---
title: Deployments
url: https://platform.claude.com/docs/en/api/beta/deployments
---

# Deployments

## Create Deployment

**POST** `/v1/deployments`

Creates a deployment, which binds an agent to an environment, credentials, initial events, and an optional schedule.

### Headers

- `"anthropic-version": optional string`

  The version of the Claude API you want to use.

  For details on versioning and the version history, see the [versioning documentation](https://platform.claude.com/docs/en/api/versioning?sdk=http).

- `"anthropic-beta": optional array of AnthropicBeta`

  This endpoint is in beta: requests must send `managed-agents-2026-04-01` in this header.

  - `string`

  - `"computer-use-2024-10-22"`

  - `"computer-use-2025-01-24"`

  - `"output-128k-2025-02-19"`

  - `"mcp-client-2025-04-04"`

  - `"mcp-client-2025-11-20"`

  - `"dev-full-thinking-2025-05-14"`

  - `"interleaved-thinking-2025-05-14"`

  - `"code-execution-2025-05-22"`

  - `"context-1m-2025-08-07"`

  - `"context-management-2025-06-27"`

  - `"model-context-window-exceeded-2025-08-26"`

  - `"fast-mode-2026-02-01"`

  - `"output-300k-2026-03-24"`

  - `"user-profiles-2026-03-24"`

  - `"user-profiles-2026-08-18"`

  - `"user-profiles-2026-09-04"`

  - `"advisor-tool-2026-03-01"`

  - `"managed-agents-2026-04-01"`

  - `"dreaming-2026-04-21"`

  - `"thinking-token-count-2026-05-13"`

  - `"server-side-fallback-2026-06-01"`

  - `"server-side-fallback-2026-07-01"`

  - `"fallback-credit-2026-06-01"`

  - `"fallback-credit-2026-07-01"`

  - `"agent-memory-2026-07-22"`

  - `"mid-conversation-tool-changes-2026-07-01"`

  - `"compact-2026-01-12"`

  - `"computer-use-2025-11-24"`

  - `"mcp-tunnels-2026-06-22"`

  - `"structured-outputs-2025-11-13"`

  - `"task-budgets-2026-03-13"`

  - `"thinking-display-updates-2026-08-18"`

  - `"mid-conversation-output-config-2026-07-01"`

  - `"thinking-binding-controls-2026-08-01"`

  - `"mid-conversation-system-clear-at-2026-08-21"`

  - `"compact-2026-09-04"`

  - `"inline-tools-2026-09-15"`

  - `"mcp-client-2026-09-15"`

  - `"ce-plugins-2026-09-01"`

  - `"spend-limit-reads-2026-09-26"`

  - `"telemetry-destinations-2026-08-11"`

  - `"webhooks-2026-10-07"`

  - `"admin-user-sign-out-2026-10-08"`

  - `"message-threads-2026-08-12"`

  - `"analytics-usage-cost-2026-08-24"`

  - `"experimental-claude-tag-2026-10-21"`

  - `"admin-ip-allowlist-2026-10-22"`

  - `"ce-claude-code-managed-settings-2026-10-06"`

  - `"ce-connectors-2026-09-16"`

  - `"ce-project-tags-2026-10-09"`

  - `"efs-2026-10-01"`

  - `"google-managed-data-controls-2026-09-01"`

  - `"mcp-client-2026-11-21"`

  - `"platform-efs-attestation-2026-11-05"`

  - `"resumption-2026-10-08"`

  - `"thinking-display-titles-2026-12-01"`

  - `"user-profiles-billing-2026-10-01"`

- `"anthropic-workspace-id": optional string`

  Optional header to select the Workspace for this request. The value is a Workspace ID (for example, `wrkspc_011CZkZaBF1tNoB5wlCeusgy`).

  Only needed for credentials that can act on more than one Workspace. A credential that belongs to a specific Workspace may omit it; if sent, it must match that Workspace.
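
The header rules above can be collected in one place. This is a minimal sketch: `deployment_headers` is a hypothetical helper, the `anthropic-version` value is the one used in this page's curl examples, and authentication headers are left out because they differ between platforms.

```bash
# Hypothetical helper: prints one "Name: value" request header per line.
# $1 (optional): Workspace ID, for credentials that span several Workspaces.
deployment_headers() {
  printf '%s\n' \
    'Content-Type: application/json' \
    'anthropic-version: 2026-10-21' \
    'anthropic-beta: managed-agents-2026-04-01'
  # Send the workspace header only when an ID was supplied.
  if [ -n "${1:-}" ]; then
    printf 'anthropic-workspace-id: %s\n' "$1"
  fi
}

deployment_headers wrkspc_011CZkZaBF1tNoB5wlCeusgy
```

With curl 7.55.0 or later, the output can be written to a file and passed as `-H @headers.txt`.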

### Body parameters

- `agent: string or BetaManagedAgentsAgentParams`

  Agent to deploy. Accepts the `agent` ID string, which pins the latest version, or an `agent` object with both id and version specified. The agent must exist and not be archived.

  - `string`

  - `BetaManagedAgentsAgentParams object`

    Specification for an Agent. Provide a specific `version`, or use the short form `agent="agent_id"` for the most recent version.

    - `type: "agent"`

    - `id: string`

      The `agent` ID.

      minLength: 1, maxLength: 128

    - `version: optional number`

      The specific `agent` version to use. Omit to use the latest version. Must be at least 1 if specified.

      format: int32

- `environment_id: string`

  ID of the `environment` defining the container configuration for sessions created from this deployment.

  minLength: 1, maxLength: 128

- `initial_events: array of BetaManagedAgentsDeploymentInitialEventParams`

  Events to send to each session immediately after creation. At least 1, maximum 50.

  - `BetaManagedAgentsUserMessageEventParams object`

    Parameters for sending a user message to the session.

    - `type: "user.message"`

    - `content: array of BetaManagedAgentsTextBlock or BetaManagedAgentsImageBlock or BetaManagedAgentsDocumentBlock or BetaManagedAgentsRedactedBlock`

      Array of content blocks for the user message.

      - `BetaManagedAgentsTextBlock object`

        Regular text content.

        - `type: "text"`

        - `text: string`

          The text content.

          minLength: 1

      - `BetaManagedAgentsImageBlock object`

        Image content, specified directly as base64 data or referenced by URL or file ID.

        - `type: "image"`

        - `source: BetaManagedAgentsBase64ImageSource or BetaManagedAgentsURLImageSource or BetaManagedAgentsFileImageSource`

          The source of the image data.

          - `BetaManagedAgentsBase64ImageSource object`

            Base64-encoded image data.

            - `type: "base64"`

            - `data: string`

              Base64-encoded image data.

              minLength: 1

            - `media_type: string`

              MIME type of the image (e.g., "image/png", "image/jpeg", "image/gif", "image/webp").

              minLength: 1

          - `BetaManagedAgentsURLImageSource object`

            Image referenced by URL.

            - `type: "url"`

            - `url: string`

              URL of the image to fetch.

              minLength: 1

          - `BetaManagedAgentsFileImageSource object`

            Image referenced by file ID.

            - `type: "file"`

            - `file_id: string`

              ID of a previously uploaded file.

              minLength: 1

      - `BetaManagedAgentsDocumentBlock object`

        Document content, specified directly as base64 data or plain text, or referenced by URL or file ID.

        - `type: "document"`

        - `source: BetaManagedAgentsBase64DocumentSource or BetaManagedAgentsPlainTextDocumentSource or BetaManagedAgentsURLDocumentSource or BetaManagedAgentsFileDocumentSource`

          The source of the document data.

          - `BetaManagedAgentsBase64DocumentSource object`

            Base64-encoded document data.

            - `type: "base64"`

            - `data: string`

              Base64-encoded document data.

              minLength: 1

            - `media_type: string`

              MIME type of the document (e.g., "application/pdf").

              minLength: 1

          - `BetaManagedAgentsPlainTextDocumentSource object`

            Plain text document content.

            - `type: "text"`

            - `data: string`

              The plain text content.

              minLength: 1

            - `media_type: "text/plain"`

              MIME type of the text content. Must be "text/plain".

          - `BetaManagedAgentsURLDocumentSource object`

            Document referenced by URL.

            - `type: "url"`

            - `url: string`

              URL of the document to fetch.

              minLength: 1

          - `BetaManagedAgentsFileDocumentSource object`

            Document referenced by file ID.

            - `type: "file"`

            - `file_id: string`

              ID of a previously uploaded file.

              minLength: 1

        - `context: optional string or null`

          Additional context about the document for the model.

        - `title: optional string or null`

          The title of the document.

      - `BetaManagedAgentsRedactedBlock object`

        Placeholder for content withheld by Anthropic model policy.

        - `type: "redacted"`

  - `BetaManagedAgentsUserDefineOutcomeEventParams object`

    Parameters for defining an outcome the agent should work toward. The agent begins work on receipt.

    - `type: "user.define_outcome"`

    - `description: string`

      What the agent should produce. This is the task specification.

    - `rubric: BetaManagedAgentsFileRubricParams or BetaManagedAgentsTextRubricParams`

      How to grade the outcome. Text or file reference.

      - `BetaManagedAgentsFileRubricParams object`

        Rubric referenced by a file uploaded via the Files API.

        - `type: "file"`

        - `file_id: string`

          ID of the rubric file.

      - `BetaManagedAgentsTextRubricParams object`

        Rubric content provided inline as text.

        - `type: "text"`

        - `content: string`

          Rubric content. Plain text or markdown — the grader treats it as freeform text. Maximum 262144 characters.

          maxLength: 262144

    - `max_iterations: optional number or null`

      Maximum number of evaluation and revision cycles before giving up. Default 3, maximum 20.

      format: int32

  - `BetaManagedAgentsSystemMessageEventParams object`

    Privileged context for the accompanying turn and all subsequent turns, appended to the session's system context as a `role: "system"` turn rather than replacing the top-level system prompt. At most one per request: it must be the final event and immediately follow the `user.message`, `user.tool_result`, or `user.custom_tool_result` it accompanies. Only supported on models that accept mid-conversation system messages.

    - `type: "system.message"`

    - `content: array of BetaManagedAgentsSystemContentBlock`

      System content blocks to append. Text-only.

      - `type: "text"`

      - `text: string`

        The text content.

        minLength: 1

- `name: string`

  Human-readable name for the deployment.

  minLength: 1, maxLength: 256

- `async_tools: optional BetaManagedAgentsSessionAsyncToolsParams`

  Whether the agent can keep working and respond to messages while its tool calls run. Applies to each session created from this deployment. With `enabled`, the request fails with a 400 if any model the agent can use does not support async tools. Defaults to `{"type": "disabled"}`.

  - `BetaManagedAgentsSessionAsyncToolsEnabledParams object`

    The agent can keep working while its tool calls run.

    - `type: "enabled"`

  - `BetaManagedAgentsSessionAsyncToolsDisabledParams object`

    The agent waits for the results of its tool calls before resuming work.

    - `type: "disabled"`

- `budget: optional BetaManagedAgentsBudgetLimit or null`

  Enforced spend ceiling, copied onto each session created from this deployment at session-creation time. Omit to leave sessions uncapped. The request is rejected if the deployment agent's model has no public list price. A multiagent roster is re-validated in full each time a fire copies the cap, and fails closed in the same way.

  - `type: "limit"`

  - `max_list_cost: BetaMonetaryAmount`

    Maximum list cost the session may accrue. List price is used regardless of any negotiated discount, so the cap fires at or before the point where the actual charge reaches this amount.

    - `amount: string`

      Amount in minor units of the currency, as an integer decimal string with no leading zeros: "2500" is $25.00 and "50" is fifty cents. The value is a string rather than a number so that no floating-point rounding is ever applied.

      maxLength: 19, pattern: ^(0|[1-9]\d*)$

    - `currency: BetaCurrency`

      Uppercase ISO-4217 currency code. `USD` is the only currency currently supported; the accepted set is closed and grows only when a new currency is priced.

- `description: optional string or null`

  Description of what the deployment does.

  maxLength: 2048

- `metadata: optional map[string]`

  Arbitrary key-value metadata. Maximum 16 pairs, keys up to 64 chars, values up to 512 chars.

- `resources: optional array of BetaManagedAgentsGitHubRepositoryResourceParams or BetaManagedAgentsFileResourceParams or BetaManagedAgentsMemoryStoreResourceParam`

  Resources (GitHub repositories, files, or memory stores) to mount into each session's container. Maximum 500.

  - `BetaManagedAgentsGitHubRepositoryResourceParams object`

    Mount a GitHub repository into the session's container.

    - `type: "github_repository"`

    - `url: string`

      GitHub URL of the repository.

      minLength: 1, maxLength: 2048

    - `authorization_token: optional string`

      GitHub authorization token used to clone the repository. Required for private repositories; optional for public ones.

      minLength: 1, maxLength: 4096

    - `checkout: optional BetaManagedAgentsBranchCheckout or BetaManagedAgentsCommitCheckout or null`

      Branch or commit to check out. Defaults to the repository's default branch.

      - `BetaManagedAgentsBranchCheckout object`

        - `type: "branch"`

        - `name: string`

          Branch name to check out.

          minLength: 1, maxLength: 255

      - `BetaManagedAgentsCommitCheckout object`

        - `type: "commit"`

        - `sha: string`

          Full commit SHA to check out.

          minLength: 7, maxLength: 64, pattern: ^[0-9a-fA-F]+$

    - `mount_path: optional string or null`

      Mount path in the container. Defaults to `/workspace/<repo-name>`.

      minLength: 1, maxLength: 4096

  - `BetaManagedAgentsFileResourceParams object`

    Mount a file uploaded via the Files API into the session.

    - `type: "file"`

    - `file_id: string`

      ID of a previously uploaded file.

      minLength: 1, maxLength: 128

    - `mount_path: optional string or null`

      Mount path in the container. Defaults to `/mnt/session/uploads/<file_id>`.

      minLength: 1, maxLength: 4096

  - `BetaManagedAgentsMemoryStoreResourceParam object`

    Parameters for attaching a memory store to an agent session.

    - `type: "memory_store"`

    - `memory_store_id: string`

      The memory store ID (`memstore_...`). Must belong to the caller's organization and workspace.

      pattern: ^memstore_[a-zA-Z0-9_]+$

    - `access: optional "read_write" or "read_only" or null`

      Access mode for the mounted store. Defaults to `read_write`. `read_only` mounts the store as a read-only filesystem.

      - `"read_write"`

      - `"read_only"`

    - `instructions: optional string or null`

      Per-attachment guidance for the agent on how to use this store. Rendered into the memory section of the system prompt. Max 4096 chars.

      maxLength: 4096

- `schedule: optional BetaManagedAgentsScheduleParams or null`

  Optional recurring cron schedule. When present, the deployment fires automatically. Both `expression` and `timezone` are required when `schedule` is set.

  - `type: "cron"`

  - `expression: string`

    5-field POSIX cron expression: minute hour day-of-month month day-of-week (e.g., `0 9 * * 1-5` for weekdays at 9am). Day-of-week is 0-7, where 0 and 7 both mean Sunday. Extended cron syntax (seconds or year fields, and the special characters `L`, `W`, `#`, and `?`) is not supported, nor are predefined shortcuts such as `@daily`.

    minLength: 1, maxLength: 256

  - `timezone: string`

    Required. IANA timezone identifier (e.g., "America/Los_Angeles", "UTC"). Validated against the IANA timezone database.

    minLength: 1

- `vault_ids: optional array of string`

  Vault IDs for stored credentials the agent can use during sessions created from this deployment. Maximum 50.
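
The `agent` parameter has two shapes. The sketch below emits either one; `agent_json` is a hypothetical helper, and it assumes the ID contains no characters that need JSON escaping.

```bash
# Hypothetical helper: prints the JSON value for the `agent` parameter.
# $1: agent ID (assumed to need no JSON escaping). $2 (optional): version.
agent_json() {
  if [ -z "${2:-}" ]; then
    # Short form: a bare ID string, resolved to the latest version.
    printf '"%s"\n' "$1"
  elif [ "$2" -ge 1 ] 2>/dev/null; then
    # Object form: selects a specific version, which must be at least 1.
    printf '{"type": "agent", "id": "%s", "version": %d}\n' "$1" "$2"
  else
    echo "version must be an integer >= 1" >&2
    return 1
  fi
}

agent_json agent_011CZkYpogX7uDKUyvBTophP
agent_json agent_011CZkYpogX7uDKUyvBTophP 1
```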
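
Two possible `initial_events` arrays are sketched here: one pairs a `user.message` with a trailing `system.message`, and the other defines an outcome with an inline rubric. The function names, the `FILE_ID` placeholder, and the title, system, and rubric text are illustrative assumptions.

```bash
# Hypothetical helper: a user message followed by a system message.
# The system.message must be last and directly follow the message it accompanies.
# FILE_ID is a placeholder for a previously uploaded file.
message_events() {
  cat <<'JSON'
[
  {
    "type": "user.message",
    "content": [
      {"type": "text", "text": "Compile yesterday's orders into report.md."},
      {"type": "document", "title": "Report template",
       "source": {"type": "file", "file_id": "FILE_ID"}}
    ]
  },
  {
    "type": "system.message",
    "content": [{"type": "text", "text": "Report all amounts in USD."}]
  }
]
JSON
}

# Hypothetical helper: an outcome graded against an inline rubric (illustrative text).
outcome_events() {
  cat <<'JSON'
[
  {
    "type": "user.define_outcome",
    "description": "Compile yesterday's orders into report.md.",
    "rubric": {"type": "text", "content": "Every order appears exactly once."},
    "max_iterations": 5
  }
]
JSON
}

message_events
outcome_events
```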
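
Because `budget.max_list_cost.amount` is a string of minor units, a dollar figure can be converted with string operations alone. A minimal sketch, assuming USD input written as whole dollars or with exactly two decimal places; `usd_to_minor` and `budget_json` are hypothetical helpers.

```bash
# Hypothetical helper: converts "25.00" or "25" to minor units without floats.
# Assumes whole dollars or exactly two decimal places.
usd_to_minor() {
  case "$1" in
    '') return 1 ;;
    *.??) whole=${1%.*}; cents=${1#*.} ;;
    *.*) return 1 ;;
    *) whole=$1; cents=00 ;;
  esac
  # Join the parts and drop leading zeros; an all-zero value becomes "0".
  amount=$(printf '%s%s\n' "$whole" "$cents" | sed 's/^0*//')
  amount=${amount:-0}
  # Enforce the documented pattern and the 19-character limit.
  printf '%s\n' "$amount" | grep -Eq '^(0|[1-9][0-9]{0,18})$' || return 1
  printf '%s\n' "$amount"
}

# Hypothetical helper: prints the JSON value for the `budget` parameter.
budget_json() {
  minor=$(usd_to_minor "$1") || return 1
  printf '{"type": "limit", "max_list_cost": {"amount": "%s", "currency": "USD"}}\n' "$minor"
}

usd_to_minor 25.00   # prints 2500
usd_to_minor 0.50    # prints 50
budget_json 25.00
```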
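
A `resources` array can mix all three resource types. In this sketch, `resources_json`, the repository URL, the branch name, `FILE_ID`, `memstore_example`, and the instructions text are all hypothetical, and the token is assumed to need no JSON escaping.

```bash
# Hypothetical helper: one resource of each type. All IDs and URLs are placeholders.
# $1: GitHub token (required for private repositories; assumed JSON-safe).
resources_json() {
  cat <<JSON
[
  {
    "type": "github_repository",
    "url": "https://github.com/example-org/orders",
    "authorization_token": "$1",
    "checkout": {"type": "branch", "name": "main"}
  },
  {"type": "file", "file_id": "FILE_ID"},
  {
    "type": "memory_store",
    "memory_store_id": "memstore_example",
    "access": "read_only",
    "instructions": "Look up past report conventions here."
  }
]
JSON
}

resources_json "${GITHUB_TOKEN:-placeholder-token}"
```

Since `mount_path` is omitted, the documented defaults would place the repository at `/workspace/orders` and the file at `/mnt/session/uploads/FILE_ID`.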
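
A client can catch the most common `schedule` mistakes before sending a request. The sketch below checks shape only: `schedule_json` is a hypothetical helper, and limiting fields to digits, `*`, `,`, `/`, and `-` is an assumption that may differ from what the server accepts. Field ranges and the timezone are left to server-side validation.

```bash
# Hypothetical helper: prints the JSON value for the `schedule` parameter.
# $1: cron expression. $2: IANA timezone (only checked for presence here).
schedule_json() {
  # Assumption: five space-separated fields of digits and * , / - only.
  # This rejects seconds or year fields, L, W, #, ?, and @ shortcuts.
  if ! printf '%s\n' "$1" | grep -Eq '^[0-9*,/-]+( [0-9*,/-]+){4}$'; then
    echo "expected a 5-field cron expression" >&2
    return 1
  fi
  if [ -z "${2:-}" ]; then
    echo "timezone is required" >&2
    return 1
  fi
  printf '{"type": "cron", "expression": "%s", "timezone": "%s"}\n' "$1" "$2"
}

# Quote the expression so the shell does not expand the asterisks.
schedule_json '0 9 * * 1-5' America/Los_Angeles
```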

### Returns

- `BetaManagedAgentsDeployment object`

  A deployment is a configured instance of an agent — it binds the agent to everything needed to run it autonomously: an environment, credentials, initial events, and an optional schedule.

  - `type: "deployment"`

  - `id: string`

    Unique identifier for this deployment.

  - `agent: BetaManagedAgentsAgentReference`

    Reference to the agent this deployment runs, resolved to a concrete version.

    - `type: "agent"`

    - `id: string`

    - `version: number`

      format: int32

  - `archived_at: string or null`

    Time the deployment was archived. Null if not archived.

    format: date-time

  - `async_tools: BetaManagedAgentsSessionAsyncTools`

    Whether the agent can keep working and respond to messages while its tool calls run. Applies to each session created from this deployment.

    - `BetaManagedAgentsSessionAsyncToolsEnabled object`

      The agent can keep working while its tool calls run.

      - `type: "enabled"`

    - `BetaManagedAgentsSessionAsyncToolsDisabled object`

      The agent waits for the results of its tool calls before resuming work.

      - `type: "disabled"`

  - `created_at: string`

    Time the deployment was created.

    format: date-time

  - `description: string or null`

    Description of what the deployment does.

  - `environment_id: string`

    ID of the `environment` where sessions run.

  - `initial_events: array of BetaManagedAgentsDeploymentInitialEvent`

    Events sent to each session immediately after creation.

    - `BetaManagedAgentsDeploymentUserMessageEvent object`

      A user message sent to the session.

      - `type: "user.message"`

      - `content: array of BetaManagedAgentsTextBlock or BetaManagedAgentsImageBlock or BetaManagedAgentsDocumentBlock or BetaManagedAgentsRedactedBlock`

        Array of content blocks for the user message.

        - `BetaManagedAgentsTextBlock object`

          Regular text content.

          - `type: "text"`

          - `text: string`

            The text content.

            minLength: 1

        - `BetaManagedAgentsImageBlock object`

          Image content, specified directly as base64 data or referenced by URL or file ID.

          - `type: "image"`

          - `source: BetaManagedAgentsBase64ImageSource or BetaManagedAgentsURLImageSource or BetaManagedAgentsFileImageSource`

            The source of the image data.

            - `BetaManagedAgentsBase64ImageSource object`

              Base64-encoded image data.

              - `type: "base64"`

              - `data: string`

                Base64-encoded image data.

                minLength: 1

              - `media_type: string`

                MIME type of the image (e.g., "image/png", "image/jpeg", "image/gif", "image/webp").

                minLength: 1

            - `BetaManagedAgentsURLImageSource object`

              Image referenced by URL.

              - `type: "url"`

              - `url: string`

                URL of the image to fetch.

                minLength: 1

            - `BetaManagedAgentsFileImageSource object`

              Image referenced by file ID.

              - `type: "file"`

              - `file_id: string`

                ID of a previously uploaded file.

                minLength: 1

        - `BetaManagedAgentsDocumentBlock object`

          Document content, specified directly as base64 data or plain text, or referenced by URL or file ID.

          - `type: "document"`

          - `source: BetaManagedAgentsBase64DocumentSource or BetaManagedAgentsPlainTextDocumentSource or BetaManagedAgentsURLDocumentSource or BetaManagedAgentsFileDocumentSource`

            The source of the document data.

            - `BetaManagedAgentsBase64DocumentSource object`

              Base64-encoded document data.

              - `type: "base64"`

              - `data: string`

                Base64-encoded document data.

                minLength: 1

              - `media_type: string`

                MIME type of the document (e.g., "application/pdf").

                minLength: 1

            - `BetaManagedAgentsPlainTextDocumentSource object`

              Plain text document content.

              - `type: "text"`

              - `data: string`

                The plain text content.

                minLength: 1

              - `media_type: "text/plain"`

                MIME type of the text content. Must be "text/plain".

            - `BetaManagedAgentsURLDocumentSource object`

              Document referenced by URL.

              - `type: "url"`

              - `url: string`

                URL of the document to fetch.

                minLength: 1

            - `BetaManagedAgentsFileDocumentSource object`

              Document referenced by file ID.

              - `type: "file"`

              - `file_id: string`

                ID of a previously uploaded file.

                minLength: 1

          - `context: optional string or null`

            Additional context about the document for the model.

          - `title: optional string or null`

            The title of the document.

        - `BetaManagedAgentsRedactedBlock object`

          Placeholder for content withheld by Anthropic model policy.

          - `type: "redacted"`

    - `BetaManagedAgentsDeploymentUserDefineOutcomeEvent object`

      An outcome the agent should work toward. The agent begins work on receipt.

      - `type: "user.define_outcome"`

      - `description: string`

        What the agent should produce. This is the task specification.

      - `rubric: BetaManagedAgentsFileRubric or BetaManagedAgentsTextRubric`

        How to grade the outcome. Text or file reference.

        - `BetaManagedAgentsFileRubric object`

          Rubric referenced by a file uploaded via the Files API.

          - `type: "file"`

          - `file_id: string`

            ID of the rubric file.

        - `BetaManagedAgentsTextRubric object`

          Rubric content provided inline as text.

          - `type: "text"`

          - `content: string`

            Rubric content. Plain text or markdown — the grader treats it as freeform text.

      - `max_iterations: optional number or null`

        Maximum number of evaluation and revision cycles before giving up. Default 3, maximum 20.

        format: int32

    - `BetaManagedAgentsDeploymentSystemMessageEvent object`

      Privileged context for the accompanying turn and all subsequent turns, appended to the session's system context as a `role: "system"` turn rather than replacing the top-level system prompt.

      - `type: "system.message"`

      - `content: array of BetaManagedAgentsSystemContentBlock`

        System content blocks to append. Text-only.

        - `type: "text"`

        - `text: string`

          The text content.

          minLength: 1

  - `metadata: map[string]`

    Arbitrary key-value metadata. Maximum 16 pairs.

  - `name: string`

    Human-readable name.

  - `paused_reason: BetaManagedAgentsDeploymentPausedReason or null`

    Why the deployment is `paused`. Non-null exactly when `status` is `paused`; null otherwise.

    - `BetaManagedAgentsManualDeploymentPausedReason object`

      The caller invoked the pause endpoint on the deployment.

      - `type: "manual"`

    - `BetaManagedAgentsErrorDeploymentPausedReason object`

      A scheduled fire recorded a failed run whose error auto-pauses the deployment.

      - `type: "error"`

      - `error: BetaManagedAgentsDeploymentPausedReasonErrorObject`

        The failed run's error.

        - `BetaManagedAgentsEnvironmentArchivedDeploymentPausedReasonErrorObject object`

          The deployment's environment was archived.

          - `type: "environment_archived_error"`

        - `BetaManagedAgentsAgentArchivedDeploymentPausedReasonErrorObject object`

          The deployment's agent was archived.

          - `type: "agent_archived_error"`

        - `BetaManagedAgentsEnvironmentNotFoundDeploymentPausedReasonErrorObject object`

          The deployment's environment no longer exists.

          - `type: "environment_not_found_error"`

        - `BetaManagedAgentsVaultNotFoundDeploymentPausedReasonErrorObject object`

          A vault referenced by the deployment no longer exists.

          - `type: "vault_not_found_error"`

        - `BetaManagedAgentsFileNotFoundDeploymentPausedReasonErrorObject object`

          A file resource referenced by the deployment no longer exists.

          - `type: "file_not_found_error"`

        - `BetaManagedAgentsSessionResourceNotFoundDeploymentPausedReasonErrorObject object`

          A referenced resource no longer exists and its kind was not reported.

          - `type: "session_resource_not_found_error"`

        - `BetaManagedAgentsWorkspaceArchivedDeploymentPausedReasonErrorObject object`

          The deployment's workspace was archived.

          - `type: "workspace_archived_error"`

        - `BetaManagedAgentsOrganizationDisabledDeploymentPausedReasonErrorObject object`

          The deployment's organization is disabled.

          - `type: "organization_disabled_error"`

        - `BetaManagedAgentsMemoryStoreArchivedDeploymentPausedReasonErrorObject object`

          A memory store referenced by the deployment is archived.

          - `type: "memory_store_archived_error"`

        - `BetaManagedAgentsSkillNotFoundDeploymentPausedReasonErrorObject object`

          A skill referenced by the deployment's agent no longer exists.

          - `type: "skill_not_found_error"`

        - `BetaManagedAgentsVaultArchivedDeploymentPausedReasonErrorObject object`

          A vault referenced by the deployment is archived.

          - `type: "vault_archived_error"`

        - `BetaManagedAgentsUnknownDeploymentPausedReasonErrorObject object`

          An unrecognized error auto-paused the deployment. A fallback variant; matches a run whose `error.type` is `unknown_error`.

          - `type: "unknown_error"`

        - `BetaManagedAgentsSelfHostedResourcesUnsupportedDeploymentPausedReasonErrorObject object`

          The deployment configures resources, but its environment is self-hosted and cannot mount them.

          - `type: "self_hosted_resources_unsupported_error"`

        - `BetaManagedAgentsMCPEgressBlockedDeploymentPausedReasonErrorObject object`

          An MCP server host used by the deployment's agent is blocked by the environment's network policy.

          - `type: "mcp_egress_blocked_error"`

  - `resources: array of BetaManagedAgentsSessionResourceConfig`

    Resources attached to sessions created from this deployment. Echoes the input minus write-only credentials.

    - `BetaManagedAgentsGitHubRepositoryResourceConfig object`

      A GitHub repository mounted into each session's container. The authorization token is write-only and never returned.

      - `type: "github_repository"`

      - `url: string`

        GitHub URL of the repository.

      - `checkout: optional BetaManagedAgentsBranchCheckout or BetaManagedAgentsCommitCheckout or null`

        Branch or commit to check out. Defaults to the repository's default branch.

        - `BetaManagedAgentsBranchCheckout object`

          - `type: "branch"`

          - `name: string`

            Branch name to check out.

            minLength: 1, maxLength: 255

        - `BetaManagedAgentsCommitCheckout object`

          - `type: "commit"`

          - `sha: string`

            Full commit SHA to check out.

            minLength: 7, maxLength: 64, pattern: ^[0-9a-fA-F]+$

      - `mount_path: optional string or null`

        Mount path in the container. Defaults to `/workspace/<repo-name>`.

    - `BetaManagedAgentsFileResourceConfig object`

      A file mounted into each session's container.

      - `type: "file"`

      - `file_id: string`

        ID of a previously uploaded file.

      - `mount_path: optional string or null`

        Mount path in the container. Defaults to `/mnt/session/uploads/<file_id>`.

    - `BetaManagedAgentsMemoryStoreResourceConfig object`

      A memory store attached to each session created from this deployment.

      - `type: "memory_store"`

      - `memory_store_id: string`

        The memory store ID (`memstore_...`). Must belong to the caller's organization and workspace.

      - `access: optional "read_write" or "read_only" or null`

        Access mode for the mounted store. Defaults to `read_write`. `read_only` mounts the store as a read-only filesystem.

        - `"read_write"`

        - `"read_only"`

      - `instructions: optional string or null`

        Per-attachment guidance for the agent on how to use this store. Rendered into the memory section of the system prompt. Max 4096 chars.

  - `schedule: BetaManagedAgentsSchedule or null`

    Recurring cron schedule. Presence enables scheduled execution; null means manual-only. Includes computed timestamps (next fire times, last run) on the cron variant.

    - `type: "cron"`

    - `expression: string`

      5-field POSIX cron expression: minute hour day-of-month month day-of-week (e.g., `0 9 * * 1-5` for weekdays at 9am). Day-of-week is 0-7, where 0 and 7 both mean Sunday. Extended cron syntax (seconds or year fields, and the special characters `L`, `W`, `#`, and `?`) is not supported, nor are predefined shortcuts such as `@daily`.

      minLength: 1, maxLength: 256

    - `timezone: string`

      IANA timezone identifier (e.g., "America/Los_Angeles", "UTC").

      minLength: 1

    - `last_run_at: optional string or null`

      Time the most recent scheduled run actually started. Null until one completes; preserved after the deployment is archived. Manual runs do not update this.

      format: date-time

    - `upcoming_runs_at: optional array of string`

      Up to 5 timestamps of upcoming cron occurrences. Non-empty for active and paused deployments (reflects what the schedule would do if unpaused); empty once the deployment is archived (`archived_at` set). Each fire is offset by a small per-schedule jitter, so a run will actually start at or shortly after its listed time.

  - `status: BetaManagedAgentsDeploymentStatus`

    Computed status of the deployment: `active` or `paused`. Archived deployments report `active` with `archived_at` set.

    - `"active"`

      The deployment is active and can run sessions. Archived deployments also report this status; check `archived_at` to distinguish them.

    - `"paused"`

      The deployment is paused. Autonomous triggers are suppressed; manual runs are still permitted.

  - `updated_at: string`

    Time the deployment was last updated.

    format: date-time

  - `vault_ids: array of string`

    Vault IDs supplying stored credentials for sessions created from this deployment.

  - `budget: optional BetaManagedAgentsBudgetLimit or null`

    Spend ceiling stamped onto each session created from this deployment. Absent when no budget is set.

    - `type: "limit"`

    - `max_list_cost: BetaMonetaryAmount`

      Maximum list cost the session may accrue. List price is used regardless of any negotiated discount, so the cap fires at or before the point where the actual charge reaches this amount.

      - `amount: string`

        Amount in minor units of the currency, as an integer decimal string with no leading zeros: "2500" is $25.00 and "50" is fifty cents. The value is a string rather than a number so that no floating-point rounding is ever applied.

        maxLength: 19, pattern: ^(0|[1-9]\d*)$

      - `currency: BetaCurrency`

        Uppercase ISO-4217 currency code. `USD` is the only currency currently supported; the accepted set is closed and grows only when a new currency is priced.
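
Because archived deployments still report `status: "active"`, `status` alone does not describe a deployment's state. One way to combine the fields is sketched below; `deployment_state` and its output labels are hypothetical, and JSON `null` is assumed to be passed as the literal string `null`.

```bash
# Hypothetical helper: summarizes a deployment's state from response fields.
# $1: status, $2: archived_at, $3: paused_reason.type ("null" stands for JSON null).
deployment_state() {
  # Check archived_at first: archived deployments also report "active".
  if [ "$2" != "null" ]; then
    echo "archived"
  elif [ "$1" = "paused" ]; then
    # paused_reason is non-null exactly when status is "paused".
    echo "paused ($3)"
  else
    echo "active"
  fi
}

deployment_state active null null                   # prints active
deployment_state paused null manual                 # prints paused (manual)
deployment_state active 2026-03-20T00:00:00Z null   # prints archived
```

When `paused_reason.type` is `error`, `paused_reason.error.type` identifies the cause (for example, `vault_archived_error`).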

### Example

```bash
curl https://api.anthropic.com/v1/deployments \
    -H 'Content-Type: application/json' \
    -H 'anthropic-version: 2026-10-21' \
    -H 'anthropic-beta: managed-agents-2026-04-01' \
    -H "Authorization: Bearer $ANTHROPIC_API_KEY" \
    -d '{
          "agent": {
            "id": "agent_011CZkYpogX7uDKUyvBTophP",
            "type": "agent"
          },
          "environment_id": "env_011CZkZ9X2dpNyB7HsEFoRfW",
          "initial_events": [
            {
              "content": [
                {
                  "text": "Compile yesterday'\''s orders into report.md.",
                  "type": "text"
                }
              ],
              "type": "user.message"
            }
          ],
          "name": "Daily order report",
          "schedule": {
            "expression": "0 9 * * 1-5",
            "timezone": "America/Los_Angeles",
            "type": "cron"
          }
        }'
```
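
The sample response includes `description`, `vault_ids`, and `budget`, which the request above does not send. A request that sets those optional fields might look like this sketch, which reuses the values from the sample response; `deployment_body` and `create_deployment` are hypothetical helpers.

```bash
# Hypothetical helper: request body including the optional fields.
# The quoted heredoc delimiter lets apostrophes appear without escaping.
deployment_body() {
  cat <<'JSON'
{
  "agent": {"id": "agent_011CZkYpogX7uDKUyvBTophP", "type": "agent"},
  "environment_id": "env_011CZkZ9X2dpNyB7HsEFoRfW",
  "name": "Daily order report",
  "description": "Compiles yesterday's orders into a report every weekday morning.",
  "initial_events": [
    {
      "type": "user.message",
      "content": [{"type": "text", "text": "Compile yesterday's orders into report.md."}]
    }
  ],
  "schedule": {"type": "cron", "expression": "0 9 * * 1-5", "timezone": "America/Los_Angeles"},
  "vault_ids": ["vlt_011CZkZDLs7fYzm1hXNPeRjv"],
  "budget": {"type": "limit", "max_list_cost": {"amount": "2500", "currency": "USD"}}
}
JSON
}

# Hypothetical helper: sends the body, which curl reads from stdin via -d @-.
create_deployment() {
  deployment_body | curl https://api.anthropic.com/v1/deployments \
    -H 'Content-Type: application/json' \
    -H 'anthropic-version: 2026-10-21' \
    -H 'anthropic-beta: managed-agents-2026-04-01' \
    -H "Authorization: Bearer $ANTHROPIC_API_KEY" \
    -d @-
}
```

Run `deployment_body` to inspect the payload, then `create_deployment` with `ANTHROPIC_API_KEY` set to send it.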

#### Response (200)

```json
{
  "id": "depl_011CZkZcDH3vPqd7xnEfwTai",
  "agent": {
    "id": "agent_011CZkYpogX7uDKUyvBTophP",
    "type": "agent",
    "version": 1
  },
  "archived_at": null,
  "async_tools": {
    "type": "disabled"
  },
  "created_at": "2026-03-15T10:00:00Z",
  "description": "Compiles yesterday's orders into a report every weekday morning.",
  "environment_id": "env_011CZkZ9X2dpNyB7HsEFoRfW",
  "initial_events": [
    {
      "content": [
        {
          "text": "Compile yesterday's orders into report.md.",
          "type": "text"
        }
      ],
      "type": "user.message"
    }
  ],
  "metadata": {},
  "name": "Daily order report",
  "paused_reason": null,
  "resources": [],
  "schedule": {
    "expression": "0 9 * * 1-5",
    "timezone": "America/Los_Angeles",
    "type": "cron",
    "last_run_at": "2026-03-16T16:00:09Z",
    "upcoming_runs_at": [
      "2026-03-17T16:00:00Z",
      "2026-03-18T16:00:00Z"
    ]
  },
  "status": "active",
  "type": "deployment",
  "updated_at": "2026-03-15T10:00:00Z",
  "vault_ids": [
    "vlt_011CZkZDLs7fYzm1hXNPeRjv"
  ],
  "budget": {
    "max_list_cost": {
      "amount": "2500",
      "currency": "USD"
    },
    "type": "limit"
  }
}
```
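
The schedule in this response is written as 9am in `America/Los_Angeles`, while `upcoming_runs_at` is reported in UTC. A minimal sketch of that conversion, assuming GNU `date` and an installed time zone database; `local_to_utc` is a hypothetical helper.

```bash
# Hypothetical helper: convert a wall-clock time in a given zone to a UTC timestamp.
# Assumes GNU date (the -d flag) and installed time zone data.
local_to_utc() {
  local epoch
  # Interpret the time in the requested zone and convert it to Unix seconds.
  epoch=$(TZ="$1" date -d "$2" +%s) || return 1
  date -u -d "@$epoch" +%Y-%m-%dT%H:%M:%SZ
}

local_to_utc America/Los_Angeles '2026-03-17 09:00'   # 2026-03-17T16:00:00Z (UTC-7)
local_to_utc America/Los_Angeles '2026-01-13 09:00'   # 2026-01-13T17:00:00Z (UTC-8)
```

The first result matches the first `upcoming_runs_at` entry. The same local time maps to a different UTC hour outside daylight saving time.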

### Example (Claude Platform on AWS)

```bash
curl https://aws-external-anthropic.$AWS_REGION.api.aws/v1/deployments \
    -H 'Content-Type: application/json' \
    -H 'anthropic-version: 2026-10-21' \
    -H 'anthropic-beta: managed-agents-2026-04-01' \
    --aws-sigv4 "aws:amz:$AWS_REGION:aws-external-anthropic" \
    --user "$AWS_ACCESS_KEY_ID:$AWS_SECRET_ACCESS_KEY" \
    -H "x-amz-security-token: $AWS_SESSION_TOKEN" \
    -H "anthropic-workspace-id: $ANTHROPIC_AWS_WORKSPACE_ID" \
    -d '{
          "agent": {
            "id": "agent_011CZkYpogX7uDKUyvBTophP",
            "type": "agent"
          },
          "environment_id": "env_011CZkZ9X2dpNyB7HsEFoRfW",
          "initial_events": [
            {
              "content": [
                {
                  "text": "Compile yesterday'\''s orders into report.md.",
                  "type": "text"
                }
              ],
              "type": "user.message"
            }
          ],
          "name": "Daily order report",
          "schedule": {
            "expression": "0 9 * * 1-5",
            "timezone": "America/Los_Angeles",
            "type": "cron"
          }
        }'
```

### Example (Google Cloud, Anthropic managed)

```bash
curl https://claude.googleapis.com/v1/projects/$ANTHROPIC_GOOGLE_CLOUD_PROJECT/locations/global/workspaces/$ANTHROPIC_GOOGLE_CLOUD_WORKSPACE_ID/invoke/v1/deployments \
    -H 'Content-Type: application/json' \
    -H 'anthropic-version: 2026-10-21' \
    -H 'anthropic-beta: managed-agents-2026-04-01' \
    -H "Authorization: Bearer $(gcloud auth application-default print-access-token)" \
    -d '{
          "agent": {
            "id": "agent_011CZkYpogX7uDKUyvBTophP",
            "type": "agent"
          },
          "environment_id": "env_011CZkZ9X2dpNyB7HsEFoRfW",
          "initial_events": [
            {
              "content": [
                {
                  "text": "Compile yesterday'\''s orders into report.md.",
                  "type": "text"
                }
              ],
              "type": "user.message"
            }
          ],
          "name": "Daily order report",
          "schedule": {
            "expression": "0 9 * * 1-5",
            "timezone": "America/Los_Angeles",
            "type": "cron"
          }
        }'
```
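
The requests above start each session with a `user.message` event on a cron schedule. A minimal sketch of a variant that starts with a `user.define_outcome` event and an inline rubric instead, assuming the request accepts the same event shape that deployments return and that omitting `schedule` yields a manual-only deployment. The function name, deployment name, and rubric text are hypothetical.

```bash
# Hypothetical helper: create a deployment driven by an outcome and a text rubric.
# Assumptions: the request event mirrors the returned user.define_outcome shape,
# and leaving out "schedule" makes the deployment manual-only.
create_outcome_deployment() {
  # -d @- reads the body from stdin; the quoted heredoc avoids shell escaping.
  curl https://api.anthropic.com/v1/deployments \
      -H 'Content-Type: application/json' \
      -H 'anthropic-version: 2026-10-21' \
      -H 'anthropic-beta: managed-agents-2026-04-01' \
      -H "Authorization: Bearer $ANTHROPIC_API_KEY" \
      -d @- <<'JSON'
{
  "agent": {
    "id": "agent_011CZkYpogX7uDKUyvBTophP",
    "type": "agent"
  },
  "environment_id": "env_011CZkZ9X2dpNyB7HsEFoRfW",
  "initial_events": [
    {
      "type": "user.define_outcome",
      "description": "Compile yesterday's orders into report.md.",
      "rubric": {
        "type": "text",
        "content": "report.md lists every order and ends with a total."
      },
      "max_iterations": 5
    }
  ],
  "name": "On-demand order report"
}
JSON
}
```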

## List Deployments

**GET** `/v1/deployments`

List Deployments

### Query parameters

- `agent_id: optional string`

  Filter by agent ID.

- `"created_at[gte]": optional string`

  Return deployments created at or after this time (inclusive).

  format: date-time

- `"created_at[lte]": optional string`

  Return deployments created at or before this time (inclusive).

  format: date-time

- `include_archived: optional boolean`

  When true, includes archived deployments. Default: false (exclude archived).

- `limit: optional number`

  Maximum results per page. Default 20, maximum 100.

  format: int32, maximum: 100

- `page: optional string`

  Opaque pagination cursor, taken from the `next_page` field of a previous response.

- `status: optional BetaManagedAgentsDeploymentStatus`

  Filter by status: `active` or `paused`. Omit for both. To include archived deployments, use `include_archived` instead; the two cannot be combined.

  - `"active"`

    The deployment is active and can run sessions. Archived deployments also report this status; check `archived_at` to distinguish them.

  - `"paused"`

    The deployment is paused. Autonomous triggers are suppressed; manual runs are still permitted.
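
These filters can be combined, except for `status` and `include_archived`. A minimal sketch of a filtered request that sends only one of those two; `list_deployments`, its argument order, and the `with-archived` keyword are hypothetical.

```bash
# Hypothetical helper: list_deployments AGENT_ID CREATED_AFTER SCOPE
# SCOPE is active, paused, or with-archived (a keyword local to this script).
list_deployments() {
  local scope
  case $3 in
    active|paused) scope="status=$3" ;;
    with-archived) scope="include_archived=true" ;;
    *) echo "scope must be active, paused, or with-archived" >&2; return 2 ;;
  esac
  # -G moves the data into the query string. --data-urlencode encodes only the
  # value, so the brackets in created_at[gte] are pre-encoded as %5B and %5D.
  curl -G https://api.anthropic.com/v1/deployments \
      -H 'anthropic-version: 2026-10-21' \
      -H 'anthropic-beta: managed-agents-2026-04-01' \
      -H "Authorization: Bearer $ANTHROPIC_API_KEY" \
      --data-urlencode "agent_id=$1" \
      --data-urlencode "created_at%5Bgte%5D=$2" \
      --data-urlencode "$scope"
}

# Usage:
# list_deployments agent_011CZkYpogX7uDKUyvBTophP 2026-03-01T00:00:00Z paused
```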

### Headers

- `"anthropic-version": optional string`

  The version of the Claude API you want to use.

  Read more about [versioning and our version history](https://platform.claude.com/docs/en/api/versioning?sdk=http).

- `"anthropic-beta": optional array of AnthropicBeta`

  This endpoint is in beta: requests must send `managed-agents-2026-04-01` in this header.

  - `string`

  - `"computer-use-2024-10-22"`

  - `"computer-use-2025-01-24"`

  - `"output-128k-2025-02-19"`

  - `"mcp-client-2025-04-04"`

  - `"mcp-client-2025-11-20"`

  - `"dev-full-thinking-2025-05-14"`

  - `"interleaved-thinking-2025-05-14"`

  - `"code-execution-2025-05-22"`

  - `"context-1m-2025-08-07"`

  - `"context-management-2025-06-27"`

  - `"model-context-window-exceeded-2025-08-26"`

  - `"fast-mode-2026-02-01"`

  - `"output-300k-2026-03-24"`

  - `"user-profiles-2026-03-24"`

  - `"user-profiles-2026-08-18"`

  - `"user-profiles-2026-09-04"`

  - `"advisor-tool-2026-03-01"`

  - `"managed-agents-2026-04-01"`

  - `"dreaming-2026-04-21"`

  - `"thinking-token-count-2026-05-13"`

  - `"server-side-fallback-2026-06-01"`

  - `"server-side-fallback-2026-07-01"`

  - `"fallback-credit-2026-06-01"`

  - `"fallback-credit-2026-07-01"`

  - `"agent-memory-2026-07-22"`

  - `"mid-conversation-tool-changes-2026-07-01"`

  - `"compact-2026-01-12"`

  - `"computer-use-2025-11-24"`

  - `"mcp-tunnels-2026-06-22"`

  - `"structured-outputs-2025-11-13"`

  - `"task-budgets-2026-03-13"`

  - `"thinking-display-updates-2026-08-18"`

  - `"mid-conversation-output-config-2026-07-01"`

  - `"thinking-binding-controls-2026-08-01"`

  - `"mid-conversation-system-clear-at-2026-08-21"`

  - `"compact-2026-09-04"`

  - `"inline-tools-2026-09-15"`

  - `"mcp-client-2026-09-15"`

  - `"ce-plugins-2026-09-01"`

  - `"spend-limit-reads-2026-09-26"`

  - `"telemetry-destinations-2026-08-11"`

  - `"webhooks-2026-10-07"`

  - `"admin-user-sign-out-2026-10-08"`

  - `"message-threads-2026-08-12"`

  - `"analytics-usage-cost-2026-08-24"`

  - `"experimental-claude-tag-2026-10-21"`

  - `"admin-ip-allowlist-2026-10-22"`

  - `"ce-claude-code-managed-settings-2026-10-06"`

  - `"ce-connectors-2026-09-16"`

  - `"ce-project-tags-2026-10-09"`

  - `"efs-2026-10-01"`

  - `"google-managed-data-controls-2026-09-01"`

  - `"mcp-client-2026-11-21"`

  - `"platform-efs-attestation-2026-11-05"`

  - `"resumption-2026-10-08"`

  - `"thinking-display-titles-2026-12-01"`

  - `"user-profiles-billing-2026-10-01"`

- `"anthropic-workspace-id": optional string`

  Optional header to select the Workspace for this request. The value is a Workspace ID (for example, `wrkspc_011CZkZaBF1tNoB5wlCeusgy`).

  Only needed for credentials that can act on more than one Workspace. A credential that belongs to a specific Workspace may omit it; if sent, it must match that Workspace.

### Returns

- `data: array of BetaManagedAgentsDeployment`

  List of deployments.

  - `type: "deployment"`

  - `id: string`

    Unique identifier for this deployment.

  - `agent: BetaManagedAgentsAgentReference`

    Reference to the agent this deployment runs, resolved to a concrete version.

    - `type: "agent"`

    - `id: string`

    - `version: number`

      format: int32

  - `archived_at: string or null`

    Time the deployment was archived. Null if not archived.

    format: date-time

  - `async_tools: BetaManagedAgentsSessionAsyncTools`

    Whether the agent can keep working and respond to messages while its tool calls run. Applies to each session created from this deployment.

    - `BetaManagedAgentsSessionAsyncToolsEnabled object`

      The agent can keep working while its tool calls run.

      - `type: "enabled"`

    - `BetaManagedAgentsSessionAsyncToolsDisabled object`

      The agent waits for the results of its tool calls before resuming work.

      - `type: "disabled"`

  - `created_at: string`

    Time the deployment was created.

    format: date-time

  - `description: string or null`

    Description of what the deployment does.

  - `environment_id: string`

    ID of the `environment` where sessions run.

  - `initial_events: array of BetaManagedAgentsDeploymentInitialEvent`

    Events sent to each session immediately after creation.

    - `BetaManagedAgentsDeploymentUserMessageEvent object`

      A user message sent to the session.

      - `type: "user.message"`

      - `content: array of BetaManagedAgentsTextBlock or BetaManagedAgentsImageBlock or BetaManagedAgentsDocumentBlock or BetaManagedAgentsRedactedBlock`

        Array of content blocks for the user message.

        - `BetaManagedAgentsTextBlock object`

          Regular text content.

          - `type: "text"`

          - `text: string`

            The text content.

            minLength: 1

        - `BetaManagedAgentsImageBlock object`

          Image content, specified directly as base64 data or referenced by URL or file ID.

          - `type: "image"`

          - `source: BetaManagedAgentsBase64ImageSource or BetaManagedAgentsURLImageSource or BetaManagedAgentsFileImageSource`

            The source of the image data.

            - `BetaManagedAgentsBase64ImageSource object`

              Base64-encoded image data.

              - `type: "base64"`

              - `data: string`

                Base64-encoded image data.

                minLength: 1

              - `media_type: string`

                MIME type of the image (e.g., "image/png", "image/jpeg", "image/gif", "image/webp").

                minLength: 1

            - `BetaManagedAgentsURLImageSource object`

              Image referenced by URL.

              - `type: "url"`

              - `url: string`

                URL of the image to fetch.

                minLength: 1

            - `BetaManagedAgentsFileImageSource object`

              Image referenced by file ID.

              - `type: "file"`

              - `file_id: string`

                ID of a previously uploaded file.

                minLength: 1

        - `BetaManagedAgentsDocumentBlock object`

          Document content, specified directly as base64 data or plain text, or referenced by URL or file ID.

          - `type: "document"`

          - `source: BetaManagedAgentsBase64DocumentSource or BetaManagedAgentsPlainTextDocumentSource or BetaManagedAgentsURLDocumentSource or BetaManagedAgentsFileDocumentSource`

            The source of the document data.

            - `BetaManagedAgentsBase64DocumentSource object`

              Base64-encoded document data.

              - `type: "base64"`

              - `data: string`

                Base64-encoded document data.

                minLength: 1

              - `media_type: string`

                MIME type of the document (e.g., "application/pdf").

                minLength: 1

            - `BetaManagedAgentsPlainTextDocumentSource object`

              Plain text document content.

              - `type: "text"`

              - `data: string`

                The plain text content.

                minLength: 1

              - `media_type: "text/plain"`

                MIME type of the text content. Must be "text/plain".

            - `BetaManagedAgentsURLDocumentSource object`

              Document referenced by URL.

              - `type: "url"`

              - `url: string`

                URL of the document to fetch.

                minLength: 1

            - `BetaManagedAgentsFileDocumentSource object`

              Document referenced by file ID.

              - `type: "file"`

              - `file_id: string`

                ID of a previously uploaded file.

                minLength: 1

          - `context: optional string or null`

            Additional context about the document for the model.

          - `title: optional string or null`

            The title of the document.

        - `BetaManagedAgentsRedactedBlock object`

          Placeholder for content withheld by Anthropic model policy.

          - `type: "redacted"`

    - `BetaManagedAgentsDeploymentUserDefineOutcomeEvent object`

      An outcome the agent should work toward. The agent begins work on receipt.

      - `type: "user.define_outcome"`

      - `description: string`

        What the agent should produce. This is the task specification.

      - `rubric: BetaManagedAgentsFileRubric or BetaManagedAgentsTextRubric`

        How to grade the outcome, given as inline text or a file reference.

        - `BetaManagedAgentsFileRubric object`

          Rubric referenced by a file uploaded via the Files API.

          - `type: "file"`

          - `file_id: string`

            ID of the rubric file.

        - `BetaManagedAgentsTextRubric object`

          Rubric content provided inline as text.

          - `type: "text"`

          - `content: string`

            Rubric content, as plain text or Markdown. The grader treats it as freeform text.

      - `max_iterations: optional number or null`

        Maximum number of evaluate-and-revise cycles before giving up. Default 3, maximum 20.

        format: int32

    - `BetaManagedAgentsDeploymentSystemMessageEvent object`

      Privileged context for the accompanying turn and all subsequent turns, appended to the session's system context as a `role: "system"` turn rather than replacing the top-level system prompt.

      - `type: "system.message"`

      - `content: array of BetaManagedAgentsSystemContentBlock`

        System content blocks to append. Text-only.

        - `type: "text"`

        - `text: string`

          The text content.

          minLength: 1

  - `metadata: map[string]`

    Arbitrary key-value metadata. Maximum 16 pairs.

  - `name: string`

    Human-readable name.

  - `paused_reason: BetaManagedAgentsDeploymentPausedReason or null`

    Why the deployment is `paused`. Non-null exactly when `status` is `paused`; null otherwise.

    - `BetaManagedAgentsManualDeploymentPausedReason object`

      The caller invoked the pause endpoint on the deployment.

      - `type: "manual"`

    - `BetaManagedAgentsErrorDeploymentPausedReason object`

      A scheduled run failed with an error that automatically pauses the deployment.

      - `type: "error"`

      - `error: BetaManagedAgentsDeploymentPausedReasonErrorObject`

        The failed run's error.

        - `BetaManagedAgentsEnvironmentArchivedDeploymentPausedReasonErrorObject object`

          The deployment's environment was archived.

          - `type: "environment_archived_error"`

        - `BetaManagedAgentsAgentArchivedDeploymentPausedReasonErrorObject object`

          The deployment's agent was archived.

          - `type: "agent_archived_error"`

        - `BetaManagedAgentsEnvironmentNotFoundDeploymentPausedReasonErrorObject object`

          The deployment's environment no longer exists.

          - `type: "environment_not_found_error"`

        - `BetaManagedAgentsVaultNotFoundDeploymentPausedReasonErrorObject object`

          A vault referenced by the deployment no longer exists.

          - `type: "vault_not_found_error"`

        - `BetaManagedAgentsFileNotFoundDeploymentPausedReasonErrorObject object`

          A file resource referenced by the deployment no longer exists.

          - `type: "file_not_found_error"`

        - `BetaManagedAgentsSessionResourceNotFoundDeploymentPausedReasonErrorObject object`

          A referenced resource no longer exists and its kind was not reported.

          - `type: "session_resource_not_found_error"`

        - `BetaManagedAgentsWorkspaceArchivedDeploymentPausedReasonErrorObject object`

          The deployment's workspace was archived.

          - `type: "workspace_archived_error"`

        - `BetaManagedAgentsOrganizationDisabledDeploymentPausedReasonErrorObject object`

          The deployment's organization is disabled.

          - `type: "organization_disabled_error"`

        - `BetaManagedAgentsMemoryStoreArchivedDeploymentPausedReasonErrorObject object`

          A memory store referenced by the deployment is archived.

          - `type: "memory_store_archived_error"`

        - `BetaManagedAgentsSkillNotFoundDeploymentPausedReasonErrorObject object`

          A skill referenced by the deployment's agent no longer exists.

          - `type: "skill_not_found_error"`

        - `BetaManagedAgentsVaultArchivedDeploymentPausedReasonErrorObject object`

          A vault referenced by the deployment is archived.

          - `type: "vault_archived_error"`

        - `BetaManagedAgentsUnknownDeploymentPausedReasonErrorObject object`

          An unrecognized error auto-paused the deployment. A fallback variant; matches a run whose `error.type` is `unknown_error`.

          - `type: "unknown_error"`

        - `BetaManagedAgentsSelfHostedResourcesUnsupportedDeploymentPausedReasonErrorObject object`

          The deployment configures resources, but its environment is self-hosted and cannot mount them.

          - `type: "self_hosted_resources_unsupported_error"`

        - `BetaManagedAgentsMCPEgressBlockedDeploymentPausedReasonErrorObject object`

          An MCP server host used by the deployment's agent is blocked by the environment's network policy.

          - `type: "mcp_egress_blocked_error"`

  - `resources: array of BetaManagedAgentsSessionResourceConfig`

    Resources attached to sessions created from this deployment. Echoes the input minus write-only credentials.

    - `BetaManagedAgentsGitHubRepositoryResourceConfig object`

      A GitHub repository mounted into each session's container. The authorization token is write-only and never returned.

      - `type: "github_repository"`

      - `url: string`

        GitHub URL of the repository.

      - `checkout: optional BetaManagedAgentsBranchCheckout or BetaManagedAgentsCommitCheckout or null`

        Branch or commit to check out. Defaults to the repository's default branch.

        - `BetaManagedAgentsBranchCheckout object`

          - `type: "branch"`

          - `name: string`

            Branch name to check out.

            minLength: 1, maxLength: 255

        - `BetaManagedAgentsCommitCheckout object`

          - `type: "commit"`

          - `sha: string`

            Full commit SHA to check out.

            minLength: 7, maxLength: 64, pattern: ^[0-9a-fA-F]+$

      - `mount_path: optional string or null`

        Mount path in the container. Defaults to `/workspace/<repo-name>`.

    - `BetaManagedAgentsFileResourceConfig object`

      A file mounted into each session's container.

      - `type: "file"`

      - `file_id: string`

        ID of a previously uploaded file.

      - `mount_path: optional string or null`

        Mount path in the container. Defaults to `/mnt/session/uploads/<file_id>`.

    - `BetaManagedAgentsMemoryStoreResourceConfig object`

      A memory store attached to each session created from this deployment.

      - `type: "memory_store"`

      - `memory_store_id: string`

        The memory store ID (`memstore_...`). Must belong to the caller's organization and workspace.

      - `access: optional "read_write" or "read_only" or null`

        Access mode for the mounted store. Defaults to `read_write`. `read_only` mounts the store as a read-only filesystem.

        - `"read_write"`

        - `"read_only"`

      - `instructions: optional string or null`

        Per-attachment guidance for the agent on how to use this store. Rendered into the memory section of the system prompt. Maximum 4096 characters.

  - `schedule: BetaManagedAgentsSchedule or null`

    Recurring cron schedule. When present, the deployment runs on this schedule; null means it runs only when triggered manually. The cron variant includes computed timestamps (upcoming run times and last run).

    - `type: "cron"`

    - `expression: string`

      5-field POSIX cron expression: minute hour day-of-month month day-of-week (e.g., `0 9 * * 1-5` for weekdays at 9am). Day-of-week is 0-7, where 0 and 7 both mean Sunday. Extended cron syntax (seconds or year fields, and the special characters `L`, `W`, `#`, and `?`) is not supported, nor are predefined shortcuts such as `@daily`.

      minLength: 1, maxLength: 256

    - `timezone: string`

      IANA timezone identifier (e.g., "America/Los_Angeles", "UTC").

      minLength: 1

    - `last_run_at: optional string or null`

      Actual start time of the most recent scheduled run. Null until a scheduled run completes; preserved after the deployment is archived. Manual runs do not update this field.

      format: date-time

    - `upcoming_runs_at: optional array of string`

      Up to 5 timestamps of upcoming cron occurrences. Non-empty for active and paused deployments (for a paused deployment, these are the times it would run if unpaused); empty once the deployment is archived (`archived_at` set). Each occurrence is offset by a small per-schedule jitter, so a run starts at or shortly after its listed time.

  - `status: BetaManagedAgentsDeploymentStatus`

    Computed status of the deployment: `active` or `paused`. Archived deployments report `active` with `archived_at` set.

    - `"active"`

      The deployment is active and can run sessions. Archived deployments also report this status; check `archived_at` to distinguish them.

    - `"paused"`

      The deployment is paused. Autonomous triggers are suppressed; manual runs are still permitted.

  - `updated_at: string`

    Time the deployment was last updated.

    format: date-time

  - `vault_ids: array of string`

    Vault IDs supplying stored credentials for sessions created from this deployment.

  - `budget: optional BetaManagedAgentsBudgetLimit or null`

    Spend ceiling applied to each session created from this deployment. Absent when no budget is set.

    - `type: "limit"`

    - `max_list_cost: BetaMonetaryAmount`

      Maximum list cost the session may accrue. List price is used regardless of any negotiated discount, so the cap triggers when, or before, the actual charge reaches this amount.

      - `amount: string`

        Amount in minor units of the currency, as an integer decimal string with no leading zeros: "2500" is $25.00 and "50" is fifty cents. Encoded as a string rather than a number so that no floating-point rounding is ever applied.

        maxLength: 19, pattern: ^(0|[1-9]\d*)$

      - `currency: BetaCurrency`

        Uppercase ISO 4217 currency code. `USD` is currently the only supported currency; the accepted set is closed and grows only when a new currency is priced.

- `next_page: optional string or null`

  Opaque cursor for the next page. Null when there are no more results.
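
The `schedule.expression` rules above can be screened locally before a request is sent. A minimal sketch of such a pre-check; `check_cron` is a hypothetical helper.

```bash
# Hypothetical pre-check for schedule.expression. The parentheses run the body
# in a subshell so that "set -f" does not leak into the caller.
check_cron() (
  [ "${#1}" -le 256 ] || exit 1
  set -f        # keep * literal while splitting
  set -- $1     # split on whitespace into fields
  # Exactly five fields: rejects seconds or year fields and shortcuts like @daily.
  [ "$#" -eq 5 ] || exit 1
  for field in "$@"; do
    # Rejects the unsupported special characters L, W, #, and ?.
    case $field in *[LW#?]*) exit 1 ;; esac
  done
)

check_cron '0 9 * * 1-5' && echo accepted    # accepted
check_cron '0 9 L * *' || echo rejected      # rejected
```

The check covers shape only; numeric ranges such as day-of-week 0-7 are left to the API.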

### Example

```bash
curl https://api.anthropic.com/v1/deployments \
    -H 'anthropic-version: 2026-10-21' \
    -H 'anthropic-beta: managed-agents-2026-04-01' \
    -H "Authorization: Bearer $ANTHROPIC_API_KEY"
```

#### Response (200)

```json
{
  "data": [
    {
      "id": "depl_011CZkZcDH3vPqd7xnEfwTai",
      "agent": {
        "id": "agent_011CZkYpogX7uDKUyvBTophP",
        "type": "agent",
        "version": 1
      },
      "archived_at": null,
      "async_tools": {
        "type": "disabled"
      },
      "created_at": "2026-03-15T10:00:00Z",
      "description": "Compiles yesterday's orders into a report every weekday morning.",
      "environment_id": "env_011CZkZ9X2dpNyB7HsEFoRfW",
      "initial_events": [
        {
          "content": [
            {
              "text": "Compile yesterday's orders into report.md.",
              "type": "text"
            }
          ],
          "type": "user.message"
        }
      ],
      "metadata": {},
      "name": "Daily order report",
      "paused_reason": null,
      "resources": [],
      "schedule": {
        "expression": "0 9 * * 1-5",
        "timezone": "America/Los_Angeles",
        "type": "cron",
        "last_run_at": "2026-03-16T16:00:09Z",
        "upcoming_runs_at": [
          "2026-03-17T16:00:00Z",
          "2026-03-18T16:00:00Z"
        ]
      },
      "status": "active",
      "type": "deployment",
      "updated_at": "2026-03-15T10:00:00Z",
      "vault_ids": [
        "vlt_011CZkZDLs7fYzm1hXNPeRjv"
      ],
      "budget": {
        "max_list_cost": {
          "amount": "2500",
          "currency": "USD"
        },
        "type": "limit"
      }
    }
  ],
  "next_page": "page_MjAyNS0wNS0xNFQwMDowMDowMFo="
}
```
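
Because archived deployments report `status: "active"`, `status` alone does not tell you whether a deployment is live. A minimal sketch that folds `status`, `archived_at`, and `paused_reason.type` into one label; `deployment_state` and the label strings are hypothetical.

```bash
# Hypothetical helper: deployment_state STATUS ARCHIVED_AT [PAUSED_REASON_TYPE]
# Pass "null" or an empty string when archived_at is null.
deployment_state() {
  if [ -n "$2" ] && [ "$2" != null ]; then
    # Checked first, since archived deployments still report "active".
    echo archived
  elif [ "$1" = paused ]; then
    # paused_reason.type is "manual" or "error" when status is "paused".
    echo "paused:${3:-unknown}"
  else
    echo active
  fi
}

deployment_state active null                   # active
deployment_state active 2026-03-20T00:00:00Z   # archived
deployment_state paused null error             # paused:error
```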

### Example (Claude Platform on AWS)

```bash
curl https://aws-external-anthropic.$AWS_REGION.api.aws/v1/deployments \
    -H 'anthropic-version: 2026-10-21' \
    -H 'anthropic-beta: managed-agents-2026-04-01' \
    --aws-sigv4 "aws:amz:$AWS_REGION:aws-external-anthropic" \
    --user "$AWS_ACCESS_KEY_ID:$AWS_SECRET_ACCESS_KEY" \
    -H "x-amz-security-token: $AWS_SESSION_TOKEN" \
    -H "anthropic-workspace-id: $ANTHROPIC_AWS_WORKSPACE_ID"
```

### Example (Google Cloud, Anthropic managed)

```bash
curl https://claude.googleapis.com/v1/projects/$ANTHROPIC_GOOGLE_CLOUD_PROJECT/locations/global/workspaces/$ANTHROPIC_GOOGLE_CLOUD_WORKSPACE_ID/invoke/v1/deployments \
    -H 'anthropic-version: 2026-10-21' \
    -H 'anthropic-beta: managed-agents-2026-04-01' \
    -H "Authorization: Bearer $(gcloud auth application-default print-access-token)"
```
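
Each request above returns a single page. A minimal sketch that walks every page, assuming `jq` is installed and that the `next_page` value is passed back unchanged as the `page` query parameter; `list_all_deployments` is a hypothetical helper.

```bash
# Hypothetical helper: print the JSON body of every page of results.
# Assumes jq is available and that next_page is sent back as the page parameter.
list_all_deployments() {
  local page="" body
  while :; do
    # -f turns HTTP errors into a non-zero exit; page is omitted on the first call.
    body=$(curl -fsS -G https://api.anthropic.com/v1/deployments \
        -H 'anthropic-version: 2026-10-21' \
        -H 'anthropic-beta: managed-agents-2026-04-01' \
        -H "Authorization: Bearer $ANTHROPIC_API_KEY" \
        --data-urlencode 'limit=100' \
        ${page:+--data-urlencode "page=$page"}) || return 1
    printf '%s\n' "$body"
    # "// empty" yields no output when next_page is null or absent.
    page=$(printf '%s\n' "$body" | jq -r '.next_page // empty')
    [ -n "$page" ] || break
  done
}

# Usage: list_all_deployments | jq -r '.data[].id'
```

The cursor is URL-encoded because it is opaque and can contain characters such as `=`.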

## Get Deployment

**GET** `/v1/deployments/{deployment_id}`

Get Deployment

### Path parameters

- `deployment_id: string`

  Unique identifier of the deployment.

### Headers

- `"anthropic-version": optional string`

  The version of the Claude API you want to use.

  Read more about [versioning and our version history](https://platform.claude.com/docs/en/api/versioning?sdk=http).

- `"anthropic-beta": optional array of AnthropicBeta`

  This endpoint is in beta: requests must send `managed-agents-2026-04-01` in this header.

  - `string`

  - `"computer-use-2024-10-22"`

  - `"computer-use-2025-01-24"`

  - `"output-128k-2025-02-19"`

  - `"mcp-client-2025-04-04"`

  - `"mcp-client-2025-11-20"`

  - `"dev-full-thinking-2025-05-14"`

  - `"interleaved-thinking-2025-05-14"`

  - `"code-execution-2025-05-22"`

  - `"context-1m-2025-08-07"`

  - `"context-management-2025-06-27"`

  - `"model-context-window-exceeded-2025-08-26"`

  - `"fast-mode-2026-02-01"`

  - `"output-300k-2026-03-24"`

  - `"user-profiles-2026-03-24"`

  - `"user-profiles-2026-08-18"`

  - `"user-profiles-2026-09-04"`

  - `"advisor-tool-2026-03-01"`

  - `"managed-agents-2026-04-01"`

  - `"dreaming-2026-04-21"`

  - `"thinking-token-count-2026-05-13"`

  - `"server-side-fallback-2026-06-01"`

  - `"server-side-fallback-2026-07-01"`

  - `"fallback-credit-2026-06-01"`

  - `"fallback-credit-2026-07-01"`

  - `"agent-memory-2026-07-22"`

  - `"mid-conversation-tool-changes-2026-07-01"`

  - `"compact-2026-01-12"`

  - `"computer-use-2025-11-24"`

  - `"mcp-tunnels-2026-06-22"`

  - `"structured-outputs-2025-11-13"`

  - `"task-budgets-2026-03-13"`

  - `"thinking-display-updates-2026-08-18"`

  - `"mid-conversation-output-config-2026-07-01"`

  - `"thinking-binding-controls-2026-08-01"`

  - `"mid-conversation-system-clear-at-2026-08-21"`

  - `"compact-2026-09-04"`

  - `"inline-tools-2026-09-15"`

  - `"mcp-client-2026-09-15"`

  - `"ce-plugins-2026-09-01"`

  - `"spend-limit-reads-2026-09-26"`

  - `"telemetry-destinations-2026-08-11"`

  - `"webhooks-2026-10-07"`

  - `"admin-user-sign-out-2026-10-08"`

  - `"message-threads-2026-08-12"`

  - `"analytics-usage-cost-2026-08-24"`

  - `"experimental-claude-tag-2026-10-21"`

  - `"admin-ip-allowlist-2026-10-22"`

  - `"ce-claude-code-managed-settings-2026-10-06"`

  - `"ce-connectors-2026-09-16"`

  - `"ce-project-tags-2026-10-09"`

  - `"efs-2026-10-01"`

  - `"google-managed-data-controls-2026-09-01"`

  - `"mcp-client-2026-11-21"`

  - `"platform-efs-attestation-2026-11-05"`

  - `"resumption-2026-10-08"`

  - `"thinking-display-titles-2026-12-01"`

  - `"user-profiles-billing-2026-10-01"`

- `"anthropic-workspace-id": optional string`

  Optional header to select the Workspace for this request. The value is a Workspace ID (for example, `wrkspc_011CZkZaBF1tNoB5wlCeusgy`).

  Only needed for credentials that can act on more than one Workspace. A credential that belongs to a specific Workspace may omit it; if sent, it must match that Workspace.
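
A minimal sketch of a request that fills in the `deployment_id` path parameter and sends `anthropic-workspace-id` only when a Workspace is given; `get_deployment` and its argument order are hypothetical.

```bash
# Hypothetical helper: get_deployment DEPLOYMENT_ID [WORKSPACE_ID]
get_deployment() {
  # ${2:+...} adds the header only when a Workspace ID is supplied.
  curl "https://api.anthropic.com/v1/deployments/$1" \
      -H 'anthropic-version: 2026-10-21' \
      -H 'anthropic-beta: managed-agents-2026-04-01' \
      -H "Authorization: Bearer $ANTHROPIC_API_KEY" \
      ${2:+-H "anthropic-workspace-id: $2"}
}

# Credential that belongs to one Workspace:
# get_deployment depl_011CZkZcDH3vPqd7xnEfwTai
# Credential that can act on several Workspaces:
# get_deployment depl_011CZkZcDH3vPqd7xnEfwTai wrkspc_011CZkZaBF1tNoB5wlCeusgy
```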

### Returns

- `BetaManagedAgentsDeployment object`

  A deployment is a configured instance of an agent. It binds the agent to everything needed to run it autonomously: an environment, credentials, initial events, and an optional schedule.

  - `type: "deployment"`

  - `id: string`

    Unique identifier for this deployment.

  - `agent: BetaManagedAgentsAgentReference`

    Reference to the agent this deployment runs, resolved to a concrete version.

    - `type: "agent"`

    - `id: string`

    - `version: number`

      format: int32

  - `archived_at: string or null`

    Time the deployment was archived. Null if not archived.

    format: date-time

  - `async_tools: BetaManagedAgentsSessionAsyncTools`

    Whether the agent can keep working and respond to messages while its tool calls run. Applies to each session created from this deployment.

    - `BetaManagedAgentsSessionAsyncToolsEnabled object`

      The agent can keep working while its tool calls run.

      - `type: "enabled"`

    - `BetaManagedAgentsSessionAsyncToolsDisabled object`

      The agent waits for the results of its tool calls before resuming work.

      - `type: "disabled"`

  - `created_at: string`

    Time the deployment was created.

    format: date-time

  - `description: string or null`

    Description of what the deployment does.

  - `environment_id: string`

    ID of the `environment` where sessions run.

  - `initial_events: array of BetaManagedAgentsDeploymentInitialEvent`

    Events sent to each session immediately after creation.

    - `BetaManagedAgentsDeploymentUserMessageEvent object`

      A user message sent to the session.

      - `type: "user.message"`

      - `content: array of BetaManagedAgentsTextBlock or BetaManagedAgentsImageBlock or BetaManagedAgentsDocumentBlock or BetaManagedAgentsRedactedBlock`

        Array of content blocks for the user message.

        - `BetaManagedAgentsTextBlock object`

          Regular text content.

          - `type: "text"`

          - `text: string`

            The text content.

            minLength: 1

        - `BetaManagedAgentsImageBlock object`

          Image content, specified directly as base64 data or referenced by URL or file ID.

          - `type: "image"`

          - `source: BetaManagedAgentsBase64ImageSource or BetaManagedAgentsURLImageSource or BetaManagedAgentsFileImageSource`

            The source of the image data.

            - `BetaManagedAgentsBase64ImageSource object`

              Base64-encoded image data.

              - `type: "base64"`

              - `data: string`

                Base64-encoded image data.

                minLength: 1

              - `media_type: string`

                MIME type of the image (e.g., "image/png", "image/jpeg", "image/gif", "image/webp").

                minLength: 1

            - `BetaManagedAgentsURLImageSource object`

              Image referenced by URL.

              - `type: "url"`

              - `url: string`

                URL of the image to fetch.

                minLength: 1

            - `BetaManagedAgentsFileImageSource object`

              Image referenced by file ID.

              - `type: "file"`

              - `file_id: string`

                ID of a previously uploaded file.

                minLength: 1

        - `BetaManagedAgentsDocumentBlock object`

          Document content, specified directly as base64 data or plain text, or referenced by URL or file ID.

          - `type: "document"`

          - `source: BetaManagedAgentsBase64DocumentSource or BetaManagedAgentsPlainTextDocumentSource or BetaManagedAgentsURLDocumentSource or BetaManagedAgentsFileDocumentSource`

            The source of the document data.

            - `BetaManagedAgentsBase64DocumentSource object`

              Base64-encoded document data.

              - `type: "base64"`

              - `data: string`

                Base64-encoded document data.

                minLength: 1

              - `media_type: string`

                MIME type of the document (e.g., "application/pdf").

                minLength: 1

            - `BetaManagedAgentsPlainTextDocumentSource object`

              Plain text document content.

              - `type: "text"`

              - `data: string`

                The plain text content.

                minLength: 1

              - `media_type: "text/plain"`

                MIME type of the text content. Must be "text/plain".

            - `BetaManagedAgentsURLDocumentSource object`

              Document referenced by URL.

              - `type: "url"`

              - `url: string`

                URL of the document to fetch.

                minLength: 1

            - `BetaManagedAgentsFileDocumentSource object`

              Document referenced by file ID.

              - `type: "file"`

              - `file_id: string`

                ID of a previously uploaded file.

                minLength: 1

          - `context: optional string or null`

            Additional context about the document for the model.

          - `title: optional string or null`

            The title of the document.

        - `BetaManagedAgentsRedactedBlock object`

          Placeholder for content withheld by Anthropic model policy.

          - `type: "redacted"`

    - `BetaManagedAgentsDeploymentUserDefineOutcomeEvent object`

      An outcome the agent should work toward. The agent begins work on receipt.

      - `type: "user.define_outcome"`

      - `description: string`

        What the agent should produce. This is the task specification.

      - `rubric: BetaManagedAgentsFileRubric or BetaManagedAgentsTextRubric`

        How to grade the outcome, given as inline text or a file reference.

        - `BetaManagedAgentsFileRubric object`

          Rubric referenced by a file uploaded via the Files API.

          - `type: "file"`

          - `file_id: string`

            ID of the rubric file.

        - `BetaManagedAgentsTextRubric object`

          Rubric content provided inline as text.

          - `type: "text"`

          - `content: string`

            Rubric content, as plain text or Markdown. The grader treats it as freeform text.

      - `max_iterations: optional number or null`

        Maximum number of evaluation-and-revision cycles before giving up. Default 3, maximum 20.

        format: int32

    - `BetaManagedAgentsDeploymentSystemMessageEvent object`

      Privileged context for the accompanying turn and all subsequent turns, appended to the session's system context as a `role: "system"` turn rather than replacing the top-level system prompt.

      - `type: "system.message"`

      - `content: array of BetaManagedAgentsSystemContentBlock`

        System content blocks to append. Text-only.

        - `type: "text"`

        - `text: string`

          The text content.

          minLength: 1

  - `metadata: map[string]`

    Arbitrary key-value metadata. Maximum 16 pairs.

  - `name: string`

    Human-readable name.

  - `paused_reason: BetaManagedAgentsDeploymentPausedReason or null`

    Why the deployment is `paused`. Non-null when `status` is `paused`; null otherwise.

    - `BetaManagedAgentsManualDeploymentPausedReason object`

      The caller invoked the pause endpoint on the deployment.

      - `type: "manual"`

    - `BetaManagedAgentsErrorDeploymentPausedReason object`

      A scheduled run failed with an error that automatically pauses the deployment.

      - `type: "error"`

      - `error: BetaManagedAgentsDeploymentPausedReasonErrorObject`

        The failed run's error.

        - `BetaManagedAgentsEnvironmentArchivedDeploymentPausedReasonErrorObject object`

          The deployment's environment was archived.

          - `type: "environment_archived_error"`

        - `BetaManagedAgentsAgentArchivedDeploymentPausedReasonErrorObject object`

          The deployment's agent was archived.

          - `type: "agent_archived_error"`

        - `BetaManagedAgentsEnvironmentNotFoundDeploymentPausedReasonErrorObject object`

          The deployment's environment no longer exists.

          - `type: "environment_not_found_error"`

        - `BetaManagedAgentsVaultNotFoundDeploymentPausedReasonErrorObject object`

          A vault referenced by the deployment no longer exists.

          - `type: "vault_not_found_error"`

        - `BetaManagedAgentsFileNotFoundDeploymentPausedReasonErrorObject object`

          A file resource referenced by the deployment no longer exists.

          - `type: "file_not_found_error"`

        - `BetaManagedAgentsSessionResourceNotFoundDeploymentPausedReasonErrorObject object`

          A referenced resource no longer exists and its kind was not reported.

          - `type: "session_resource_not_found_error"`

        - `BetaManagedAgentsWorkspaceArchivedDeploymentPausedReasonErrorObject object`

          The deployment's workspace was archived.

          - `type: "workspace_archived_error"`

        - `BetaManagedAgentsOrganizationDisabledDeploymentPausedReasonErrorObject object`

          The deployment's organization is disabled.

          - `type: "organization_disabled_error"`

        - `BetaManagedAgentsMemoryStoreArchivedDeploymentPausedReasonErrorObject object`

          A memory store referenced by the deployment is archived.

          - `type: "memory_store_archived_error"`

        - `BetaManagedAgentsSkillNotFoundDeploymentPausedReasonErrorObject object`

          A skill referenced by the deployment's agent no longer exists.

          - `type: "skill_not_found_error"`

        - `BetaManagedAgentsVaultArchivedDeploymentPausedReasonErrorObject object`

          A vault referenced by the deployment is archived.

          - `type: "vault_archived_error"`

        - `BetaManagedAgentsUnknownDeploymentPausedReasonErrorObject object`

          An unrecognized error auto-paused the deployment. A fallback variant; matches a run whose `error.type` is `unknown_error`.

          - `type: "unknown_error"`

        - `BetaManagedAgentsSelfHostedResourcesUnsupportedDeploymentPausedReasonErrorObject object`

          The deployment configures resources, but its environment is self-hosted and cannot mount them.

          - `type: "self_hosted_resources_unsupported_error"`

        - `BetaManagedAgentsMCPEgressBlockedDeploymentPausedReasonErrorObject object`

          An MCP server host used by the deployment's agent is blocked by the environment's network policy.

          - `type: "mcp_egress_blocked_error"`

  - `resources: array of BetaManagedAgentsSessionResourceConfig`

    Resources attached to sessions created from this deployment. Echoes the input minus write-only credentials.

    - `BetaManagedAgentsGitHubRepositoryResourceConfig object`

      A GitHub repository mounted into each session's container. The authorization token is write-only and never returned.

      - `type: "github_repository"`

      - `url: string`

        GitHub URL of the repository.

      - `checkout: optional BetaManagedAgentsBranchCheckout or BetaManagedAgentsCommitCheckout or null`

        Branch or commit to check out. Defaults to the repository's default branch.

        - `BetaManagedAgentsBranchCheckout object`

          - `type: "branch"`

          - `name: string`

            Branch name to check out.

            minLength: 1, maxLength: 255

        - `BetaManagedAgentsCommitCheckout object`

          - `type: "commit"`

          - `sha: string`

            Full commit SHA to check out.

            minLength: 7, maxLength: 64, pattern: ^[0-9a-fA-F]+$

      - `mount_path: optional string or null`

        Mount path in the container. Defaults to `/workspace/<repo-name>`.

    - `BetaManagedAgentsFileResourceConfig object`

      A file mounted into each session's container.

      - `type: "file"`

      - `file_id: string`

        ID of a previously uploaded file.

      - `mount_path: optional string or null`

        Mount path in the container. Defaults to `/mnt/session/uploads/<file_id>`.

    - `BetaManagedAgentsMemoryStoreResourceConfig object`

      A memory store attached to each session created from this deployment.

      - `type: "memory_store"`

      - `memory_store_id: string`

        The memory store ID (`memstore_...`). Must belong to the caller's organization and workspace.

      - `access: optional "read_write" or "read_only" or null`

        Access mode for the mounted store. Defaults to `read_write`. `read_only` mounts the store as a read-only filesystem.

        - `"read_write"`

        - `"read_only"`

      - `instructions: optional string or null`

        Per-attachment guidance for the agent on how to use this store. Rendered into the memory section of the system prompt. Maximum 4096 characters.

  - `schedule: BetaManagedAgentsSchedule or null`

    Recurring cron schedule. Presence enables scheduled execution; null means manual-only. Includes computed timestamps (next fire times, last run) on the cron variant.

    - `type: "cron"`

    - `expression: string`

      5-field POSIX cron expression: minute hour day-of-month month day-of-week (e.g., `0 9 * * 1-5` for weekdays at 9am). Day-of-week is 0-7, where 0 and 7 both mean Sunday. Extended cron syntax (seconds or year fields, and the special characters `L`, `W`, `#`, and `?`) is not supported, nor are predefined shortcuts such as `@daily`.

      minLength: 1, maxLength: 256

    - `timezone: string`

      IANA timezone identifier (e.g., "America/Los_Angeles", "UTC").

      minLength: 1

    - `last_run_at: optional string or null`

      Time the most recent scheduled run actually started. Null until one completes; preserved after the deployment is archived. Manual runs do not update this.

      format: date-time

    - `upcoming_runs_at: optional array of string`

      Up to 5 timestamps of upcoming cron occurrences. Non-empty for active and paused deployments (for a paused deployment, it reflects what the schedule would do if unpaused); empty once the deployment is archived (`archived_at` set). Each occurrence is offset by a small per-schedule jitter, so a run starts at or shortly after its listed time.

  - `status: BetaManagedAgentsDeploymentStatus`

    Computed status of the deployment: `active` or `paused`. Archived deployments report `active` with `archived_at` set.

    - `"active"`

      The deployment is active and can run sessions. Archived deployments also report this status; check `archived_at` to distinguish them.

    - `"paused"`

      The deployment is paused. Autonomous triggers are suppressed; manual runs are still permitted.

  - `updated_at: string`

    Time the deployment was last updated.

    format: date-time

  - `vault_ids: array of string`

    Vault IDs supplying stored credentials for sessions created from this deployment.

  - `budget: optional BetaManagedAgentsBudgetLimit or null`

    Spend ceiling copied onto each session created from this deployment. Absent when no budget is set.

    - `type: "limit"`

    - `max_list_cost: BetaMonetaryAmount`

      Maximum list cost the session may accrue. List price is used regardless of any negotiated discount, so the cap triggers no later than the point where the actual charge would reach it.

      - `amount: string`

        Amount in minor units of the currency, as an integer decimal string with no leading zeros: "2500" is $25.00 and "50" is fifty cents. It is a string rather than a number so that no floating-point rounding is ever applied.

        maxLength: 19, pattern: ^(0|[1-9]\d*)$

      - `currency: BetaCurrency`

        Uppercase ISO-4217 currency code. `USD` is the only currency currently supported; the accepted set is closed and grows only when a new currency is priced.
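
The `budget.max_list_cost.amount` field arrives as a string of minor units, so it needs converting before display. A minimal sketch, assuming `USD` (two minor-unit digits); `format_usd` is a hypothetical helper, not part of the API.

```bash
# Hypothetical helper: render a USD minor-unit string such as "2500" as dollars.
format_usd() {
  amount=$1

  # Mirror the schema: "0", or 1 to 19 digits with no leading zero.
  if ! printf '%s\n' "$amount" | grep -Eq '^(0|[1-9][0-9]{0,18})$'; then
    echo "invalid amount: $amount" >&2
    return 1
  fi

  # Left-pad to three digits so there is always a dollars part.
  while [ "${#amount}" -lt 3 ]; do
    amount="0$amount"
  done

  # Assumes two minor-unit digits (USD): the last two characters are cents.
  dollars=${amount%??}
  cents=${amount#"$dollars"}
  printf '$%s.%s\n' "$dollars" "$cents"
}

format_usd 2500  # prints $25.00
format_usd 50    # prints $0.50
```

Slicing the string instead of dividing avoids both rounding and overflow: a 19-digit amount can exceed the range of a signed 64-bit integer.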

### Example

```bash
curl https://api.anthropic.com/v1/deployments/$DEPLOYMENT_ID \
    -H 'anthropic-version: 2026-10-21' \
    -H 'anthropic-beta: managed-agents-2026-04-01' \
    -H "Authorization: Bearer $ANTHROPIC_API_KEY"
```

#### Response (200)

```json
{
  "id": "depl_011CZkZcDH3vPqd7xnEfwTai",
  "agent": {
    "id": "agent_011CZkYpogX7uDKUyvBTophP",
    "type": "agent",
    "version": 1
  },
  "archived_at": null,
  "async_tools": {
    "type": "disabled"
  },
  "created_at": "2026-03-15T10:00:00Z",
  "description": "Compiles yesterday's orders into a report every weekday morning.",
  "environment_id": "env_011CZkZ9X2dpNyB7HsEFoRfW",
  "initial_events": [
    {
      "content": [
        {
          "text": "Compile yesterday's orders into report.md.",
          "type": "text"
        }
      ],
      "type": "user.message"
    }
  ],
  "metadata": {},
  "name": "Daily order report",
  "paused_reason": null,
  "resources": [],
  "schedule": {
    "expression": "0 9 * * 1-5",
    "timezone": "America/Los_Angeles",
    "type": "cron",
    "last_run_at": "2026-03-16T16:00:09Z",
    "upcoming_runs_at": [
      "2026-03-17T16:00:00Z",
      "2026-03-18T16:00:00Z"
    ]
  },
  "status": "active",
  "type": "deployment",
  "updated_at": "2026-03-15T10:00:00Z",
  "vault_ids": [
    "vlt_011CZkZDLs7fYzm1hXNPeRjv"
  ],
  "budget": {
    "max_list_cost": {
      "amount": "2500",
      "currency": "USD"
    },
    "type": "limit"
  }
}
```
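
Because archived deployments still report `status: "active"`, `status` alone does not tell you whether a deployment is live. One way to combine `status`, `archived_at`, and `paused_reason` is sketched here; `deployment_state` and `state_from_json` are hypothetical helpers, the output labels are arbitrary, and `state_from_json` assumes `jq` is installed.

```bash
# Hypothetical helper. Arguments: status, archived_at, paused_reason.type,
# paused_reason.error.type, with the literal word "null" for null values.
deployment_state() {
  if [ "$2" != "null" ]; then
    # Check archived_at first: archived deployments also report "active".
    echo "archived"
  elif [ "$1" = "paused" ] && [ "$3" = "error" ]; then
    echo "paused (error: $4)"
  elif [ "$1" = "paused" ]; then
    echo "paused ($3)"
  else
    echo "active"
  fi
}

# Hypothetical helper (assumes jq): read a deployment object from stdin.
# The substitution is left unquoted so it splits into four arguments.
state_from_json() {
  deployment_state $(jq -r \
    '"\(.status) \(.archived_at) \(.paused_reason.type) \(.paused_reason.error.type)"')
}

# Values taken from the response above.
deployment_state active null null null  # prints active
```

To classify a live deployment, pipe the output of the retrieve request into `state_from_json`.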

### Example (Claude Platform on AWS)

```bash
curl https://aws-external-anthropic.$AWS_REGION.api.aws/v1/deployments/$DEPLOYMENT_ID \
    -H 'anthropic-version: 2026-10-21' \
    -H 'anthropic-beta: managed-agents-2026-04-01' \
    --aws-sigv4 "aws:amz:$AWS_REGION:aws-external-anthropic" \
    --user "$AWS_ACCESS_KEY_ID:$AWS_SECRET_ACCESS_KEY" \
    -H "x-amz-security-token: $AWS_SESSION_TOKEN" \
    -H "anthropic-workspace-id: $ANTHROPIC_AWS_WORKSPACE_ID"
```

### Example (Google Cloud, Anthropic managed)

```bash
curl https://claude.googleapis.com/v1/projects/$ANTHROPIC_GOOGLE_CLOUD_PROJECT/locations/global/workspaces/$ANTHROPIC_GOOGLE_CLOUD_WORKSPACE_ID/invoke/v1/deployments/$DEPLOYMENT_ID \
    -H 'anthropic-version: 2026-10-21' \
    -H 'anthropic-beta: managed-agents-2026-04-01' \
    -H "Authorization: Bearer $(gcloud auth application-default print-access-token)"
```

## Update Deployment

**POST** `/v1/deployments/{deployment_id}`

Update a deployment. Fields omitted from the request body are preserved.

### Path parameters

- `deployment_id: string`

  Unique identifier of the deployment to update.

### Headers

- `"anthropic-version": optional string`

  The version of the Claude API you want to use.

  Read more about versioning and our version history [here](https://platform.claude.com/docs/en/api/versioning?sdk=http).

- `"anthropic-beta": optional array of AnthropicBeta`

  This endpoint is in beta: requests must send `managed-agents-2026-04-01` in this header.

  - `string`

  - `"computer-use-2024-10-22"`

  - `"computer-use-2025-01-24"`

  - `"output-128k-2025-02-19"`

  - `"mcp-client-2025-04-04"`

  - `"mcp-client-2025-11-20"`

  - `"dev-full-thinking-2025-05-14"`

  - `"interleaved-thinking-2025-05-14"`

  - `"code-execution-2025-05-22"`

  - `"context-1m-2025-08-07"`

  - `"context-management-2025-06-27"`

  - `"model-context-window-exceeded-2025-08-26"`

  - `"fast-mode-2026-02-01"`

  - `"output-300k-2026-03-24"`

  - `"user-profiles-2026-03-24"`

  - `"user-profiles-2026-08-18"`

  - `"user-profiles-2026-09-04"`

  - `"advisor-tool-2026-03-01"`

  - `"managed-agents-2026-04-01"`

  - `"dreaming-2026-04-21"`

  - `"thinking-token-count-2026-05-13"`

  - `"server-side-fallback-2026-06-01"`

  - `"server-side-fallback-2026-07-01"`

  - `"fallback-credit-2026-06-01"`

  - `"fallback-credit-2026-07-01"`

  - `"agent-memory-2026-07-22"`

  - `"mid-conversation-tool-changes-2026-07-01"`

  - `"compact-2026-01-12"`

  - `"computer-use-2025-11-24"`

  - `"mcp-tunnels-2026-06-22"`

  - `"structured-outputs-2025-11-13"`

  - `"task-budgets-2026-03-13"`

  - `"thinking-display-updates-2026-08-18"`

  - `"mid-conversation-output-config-2026-07-01"`

  - `"thinking-binding-controls-2026-08-01"`

  - `"mid-conversation-system-clear-at-2026-08-21"`

  - `"compact-2026-09-04"`

  - `"inline-tools-2026-09-15"`

  - `"mcp-client-2026-09-15"`

  - `"ce-plugins-2026-09-01"`

  - `"spend-limit-reads-2026-09-26"`

  - `"telemetry-destinations-2026-08-11"`

  - `"webhooks-2026-10-07"`

  - `"admin-user-sign-out-2026-10-08"`

  - `"message-threads-2026-08-12"`

  - `"analytics-usage-cost-2026-08-24"`

  - `"experimental-claude-tag-2026-10-21"`

  - `"admin-ip-allowlist-2026-10-22"`

  - `"ce-claude-code-managed-settings-2026-10-06"`

  - `"ce-connectors-2026-09-16"`

  - `"ce-project-tags-2026-10-09"`

  - `"efs-2026-10-01"`

  - `"google-managed-data-controls-2026-09-01"`

  - `"mcp-client-2026-11-21"`

  - `"platform-efs-attestation-2026-11-05"`

  - `"resumption-2026-10-08"`

  - `"thinking-display-titles-2026-12-01"`

  - `"user-profiles-billing-2026-10-01"`

- `"anthropic-workspace-id": optional string`

  Optional header to select the Workspace for this request. The value is a Workspace ID (for example, `wrkspc_011CZkZaBF1tNoB5wlCeusgy`).

  Only needed for credentials that can act on more than one Workspace. A credential that belongs to a specific Workspace may omit it; if sent, it must match that Workspace.
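
The headers above can be assembled once and reused, adding `anthropic-workspace-id` only when a Workspace needs selecting. A minimal sketch: `deployment_headers`, `update_deployment`, and the `ANTHROPIC_WORKSPACE_ID` variable are hypothetical names, the `content-type` header is assumed for the JSON body, and `-H @-` assumes curl 7.55.0 or later.

```bash
# Hypothetical helper: print one request header per line.
deployment_headers() {
  printf '%s\n' \
    'anthropic-version: 2026-10-21' \
    'anthropic-beta: managed-agents-2026-04-01' \
    'content-type: application/json' \
    "Authorization: Bearer $ANTHROPIC_API_KEY"

  # ANTHROPIC_WORKSPACE_ID is an assumed variable name; skip the header if unset.
  if [ -n "${ANTHROPIC_WORKSPACE_ID:-}" ]; then
    printf 'anthropic-workspace-id: %s\n' "$ANTHROPIC_WORKSPACE_ID"
  fi
}

# Hypothetical helper. Arguments: deployment ID, JSON body.
# -H @- reads the headers from stdin; -d makes the request a POST.
update_deployment() {
  deployment_headers |
    curl "https://api.anthropic.com/v1/deployments/$1" -H @- -d "$2"
}
```

For example, `update_deployment "$DEPLOYMENT_ID" '{"name": "Daily order report"}'` should change only the name. Passing headers on stdin also keeps the API key off the curl command line.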

### Body parameters

- `agent: optional string or BetaManagedAgentsAgentParams`

  Agent to deploy. Accepts the `agent` ID string, which re-pins to the latest version, or an `agent` object with both `id` and `version` specified. Omit to preserve. Cannot be cleared.

  - `string`

  - `BetaManagedAgentsAgentParams object`

    Specification for an Agent. Provide a specific `version`, or use the short form `agent="agent_id"` for the most recent version.

    - `type: "agent"`

    - `id: string`

      The `agent` ID.

      minLength: 1, maxLength: 128

    - `version: optional number`

      The specific `agent` version to use. Omit to use the latest version. Must be at least 1 if specified.

      format: int32

- `async_tools: optional BetaManagedAgentsSessionAsyncToolsParams`

  Whether the agent in future sessions can keep working and respond to messages while its tool calls run. With `enabled`, the request fails with a 400 error if any model the agent can use does not support async tools. Omit to preserve; cannot be null. Applies from the next run.

  - `BetaManagedAgentsSessionAsyncToolsEnabledParams object`

    The agent can keep working while its tool calls run.

    - `type: "enabled"`

  - `BetaManagedAgentsSessionAsyncToolsDisabledParams object`

    The agent waits for the results of its tool calls before resuming work.

    - `type: "disabled"`

- `budget: optional BetaManagedAgentsBudgetLimit or null`

  Spend ceiling for future sessions. Full replacement. Omit to preserve; send null to clear (sessions created afterwards are uncapped). The deployment agent's model must have a public list price, or the request is rejected. A multiagent roster is re-validated in full each time a run copies the cap, and that check fails closed in the same way.

  - `type: "limit"`

  - `max_list_cost: BetaMonetaryAmount`

    Maximum list cost the session may accrue. List price is used regardless of any negotiated discount, so the cap triggers no later than the point where the actual charge would reach it.

    - `amount: string`

      Amount in minor units of the currency, as an integer decimal string with no leading zeros: "2500" is $25.00 and "50" is fifty cents. It is a string rather than a number so that no floating-point rounding is ever applied.

      maxLength: 19, pattern: ^(0|[1-9]\d*)$

    - `currency: BetaCurrency`

      Uppercase ISO-4217 currency code. `USD` is the only currency currently supported; the accepted set is closed and grows only when a new currency is priced.

- `description: optional string or null`

  Description of what the deployment does. Omit to preserve; send an empty string or null to clear.

  maxLength: 2048

- `environment_id: optional string`

  ID of the `environment` where sessions run. Omit to preserve. Cannot be cleared.

  maxLength: 128

- `initial_events: optional array of BetaManagedAgentsDeploymentInitialEventParams`

  Events sent to each session immediately after creation. Full replacement. Omit to preserve. Cannot be cleared. Must contain 1 to 50 events.

  - `BetaManagedAgentsUserMessageEventParams object`

    Parameters for sending a user message to the session.

    - `type: "user.message"`

    - `content: array of BetaManagedAgentsTextBlock or BetaManagedAgentsImageBlock or BetaManagedAgentsDocumentBlock or BetaManagedAgentsRedactedBlock`

      Array of content blocks for the user message.

      - `BetaManagedAgentsTextBlock object`

        Regular text content.

        - `type: "text"`

        - `text: string`

          The text content.

          minLength: 1

      - `BetaManagedAgentsImageBlock object`

        Image content, specified directly as base64 data or referenced by URL or file ID.

        - `type: "image"`

        - `source: BetaManagedAgentsBase64ImageSource or BetaManagedAgentsURLImageSource or BetaManagedAgentsFileImageSource`

          The source of the image data.

          - `BetaManagedAgentsBase64ImageSource object`

            Base64-encoded image data.

            - `type: "base64"`

            - `data: string`

              Base64-encoded image data.

              minLength: 1

            - `media_type: string`

              MIME type of the image (e.g., "image/png", "image/jpeg", "image/gif", "image/webp").

              minLength: 1

          - `BetaManagedAgentsURLImageSource object`

            Image referenced by URL.

            - `type: "url"`

            - `url: string`

              URL of the image to fetch.

              minLength: 1

          - `BetaManagedAgentsFileImageSource object`

            Image referenced by file ID.

            - `type: "file"`

            - `file_id: string`

              ID of a previously uploaded file.

              minLength: 1

      - `BetaManagedAgentsDocumentBlock object`

        Document content, specified directly as base64 data or plain text, or referenced by URL or file ID.

        - `type: "document"`

        - `source: BetaManagedAgentsBase64DocumentSource or BetaManagedAgentsPlainTextDocumentSource or BetaManagedAgentsURLDocumentSource or BetaManagedAgentsFileDocumentSource`

          The source of the document data.

          - `BetaManagedAgentsBase64DocumentSource object`

            Base64-encoded document data.

            - `type: "base64"`

            - `data: string`

              Base64-encoded document data.

              minLength: 1

            - `media_type: string`

              MIME type of the document (e.g., "application/pdf").

              minLength: 1

          - `BetaManagedAgentsPlainTextDocumentSource object`

            Plain text document content.

            - `type: "text"`

            - `data: string`

              The plain text content.

              minLength: 1

            - `media_type: "text/plain"`

              MIME type of the text content. Must be "text/plain".

          - `BetaManagedAgentsURLDocumentSource object`

            Document referenced by URL.

            - `type: "url"`

            - `url: string`

              URL of the document to fetch.

              minLength: 1

          - `BetaManagedAgentsFileDocumentSource object`

            Document referenced by file ID.

            - `type: "file"`

            - `file_id: string`

              ID of a previously uploaded file.

              minLength: 1

        - `context: optional string or null`

          Additional context about the document for the model.

        - `title: optional string or null`

          The title of the document.

      - `BetaManagedAgentsRedactedBlock object`

        Placeholder for content withheld by Anthropic model policy.

        - `type: "redacted"`

  - `BetaManagedAgentsUserDefineOutcomeEventParams object`

    Parameters for defining an outcome the agent should work toward. The agent begins work on receipt.

    - `type: "user.define_outcome"`

    - `description: string`

      What the agent should produce. This is the task specification.

    - `rubric: BetaManagedAgentsFileRubricParams or BetaManagedAgentsTextRubricParams`

      How to grade the outcome, given as inline text or a file reference.

      - `BetaManagedAgentsFileRubricParams object`

        Rubric referenced by a file uploaded via the Files API.

        - `type: "file"`

        - `file_id: string`

          ID of the rubric file.

      - `BetaManagedAgentsTextRubricParams object`

        Rubric content provided inline as text.

        - `type: "text"`

        - `content: string`

          Rubric content, as plain text or Markdown. The grader treats it as freeform text. Maximum 262144 characters.

          maxLength: 262144

    - `max_iterations: optional number or null`

      Maximum number of evaluation-and-revision cycles before giving up. Default 3, maximum 20.

      format: int32

  - `BetaManagedAgentsSystemMessageEventParams object`

    Privileged context for the accompanying turn and all subsequent turns, appended to the session's system context as a `role: "system"` turn rather than replacing the top-level system prompt. At most one per request: it must be the final event and immediately follow the `user.message`, `user.tool_result`, or `user.custom_tool_result` it accompanies. Only supported on models that accept mid-conversation system messages.

    - `type: "system.message"`

    - `content: array of BetaManagedAgentsSystemContentBlock`

      System content blocks to append. Text-only.

      - `type: "text"`

      - `text: string`

        The text content.

        minLength: 1

- `metadata: optional map[string] or null`

  Metadata patch. Set a key to a string to upsert it, or to null to delete it. Omit the field to preserve. The stored metadata is limited to 16 keys (up to 64 characters each) with values up to 512 characters.

- `name: optional string`

  Human-readable name. Must be non-empty. Omit to preserve. Cannot be cleared.

  maxLength: 256

- `resources: optional array of BetaManagedAgentsGitHubRepositoryResourceParams or BetaManagedAgentsFileResourceParams or BetaManagedAgentsMemoryStoreResourceParam or null`

  Session resources. Full replacement. Omit to preserve; send an empty array or null to clear. Maximum 500.

  - `BetaManagedAgentsGitHubRepositoryResourceParams object`

    Mount a GitHub repository into the session's container.

    - `type: "github_repository"`

    - `url: string`

      GitHub URL of the repository.

      minLength: 1, maxLength: 2048

    - `authorization_token: optional string`

      GitHub authorization token used to clone the repository. Required for private repositories; optional for public ones.

      minLength: 1, maxLength: 4096

    - `checkout: optional BetaManagedAgentsBranchCheckout or BetaManagedAgentsCommitCheckout or null`

      Branch or commit to check out. Defaults to the repository's default branch.

      - `BetaManagedAgentsBranchCheckout object`

        - `type: "branch"`

        - `name: string`

          Branch name to check out.

          minLength: 1, maxLength: 255

      - `BetaManagedAgentsCommitCheckout object`

        - `type: "commit"`

        - `sha: string`

          Full commit SHA to check out.

          minLength: 7, maxLength: 64, pattern: ^[0-9a-fA-F]+$

    - `mount_path: optional string or null`

      Mount path in the container. Defaults to `/workspace/<repo-name>`.

      minLength: 1, maxLength: 4096

  - `BetaManagedAgentsFileResourceParams object`

    Mount a file uploaded via the Files API into the session.

    - `type: "file"`

    - `file_id: string`

      ID of a previously uploaded file.

      minLength: 1, maxLength: 128

    - `mount_path: optional string or null`

      Mount path in the container. Defaults to `/mnt/session/uploads/<file_id>`.

      minLength: 1, maxLength: 4096

  - `BetaManagedAgentsMemoryStoreResourceParam object`

    Parameters for attaching a memory store to an agent session.

    - `type: "memory_store"`

    - `memory_store_id: string`

      The memory store ID (`memstore_...`). Must belong to the caller's organization and workspace.

      pattern: ^memstore_[a-zA-Z0-9_]+$

    - `access: optional "read_write" or "read_only" or null`

      Access mode for the mounted store. Defaults to `read_write`. `read_only` mounts the store as a read-only filesystem.

      - `"read_write"`

      - `"read_only"`

    - `instructions: optional string or null`

      Per-attachment guidance for the agent on how to use this store. Rendered into the memory section of the system prompt. Maximum 4096 characters.

      maxLength: 4096

- `schedule: optional BetaManagedAgentsScheduleParams or null`

  Cron schedule. Full replacement. Omit to preserve; send null to clear (revert to manual-only).

  - `type: "cron"`

  - `expression: string`

    5-field POSIX cron expression: minute hour day-of-month month day-of-week (e.g., `0 9 * * 1-5` for weekdays at 9am). Day-of-week is 0-7, where 0 and 7 both mean Sunday. Extended cron syntax (seconds or year fields, and the special characters `L`, `W`, `#`, and `?`) is not supported, nor are predefined shortcuts such as `@daily`.

    minLength: 1, maxLength: 256

  - `timezone: string`

    Required. IANA timezone identifier (e.g., "America/Los_Angeles", "UTC"). Validated against the IANA timezone database.

    minLength: 1

- `vault_ids: optional array of string or null`

  Vault IDs. Full replacement. Omit to preserve; send an empty array or null to clear. Maximum 50.
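
The parameters above follow four update behaviors: omit to preserve, replace in full, clear, and (for `metadata`) patch by key. A minimal sketch of one request that uses all four; the schedule values, the metadata keys, and `send_update` are illustrative.

```bash
# schedule:  full replacement (hypothetical new time, weekdays at 8:30am)
# budget:    null clears the cap for sessions created afterwards
# vault_ids: an empty array clears the list
# metadata:  patch; upserts "team" and deletes "legacy_owner" (hypothetical keys)
# Fields left out, such as name and agent, are preserved.
body=$(cat <<'JSON'
{
  "schedule": {
    "type": "cron",
    "expression": "30 8 * * 1-5",
    "timezone": "America/Los_Angeles"
  },
  "budget": null,
  "vault_ids": [],
  "metadata": {"team": "ops", "legacy_owner": null}
}
JSON
)

# Hypothetical wrapper; call it to send the request. -d makes it a POST.
send_update() {
  curl "https://api.anthropic.com/v1/deployments/$DEPLOYMENT_ID" \
      -H 'anthropic-version: 2026-10-21' \
      -H 'anthropic-beta: managed-agents-2026-04-01' \
      -H 'content-type: application/json' \
      -H "Authorization: Bearer $ANTHROPIC_API_KEY" \
      -d "$body"
}
```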
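
The ordering rule for `system.message` in `initial_events` is easiest to see in a request body. A sketch of two alternative bodies, one pairing a user message with a trailing system message and one defining an outcome; `message_body`, `outcome_body`, the system text, and the rubric text are made up for illustration.

```bash
# Hypothetical helper: system.message is last and directly follows the
# user.message it accompanies.
message_body() {
  cat <<'JSON'
{
  "initial_events": [
    {
      "type": "user.message",
      "content": [{"type": "text", "text": "Compile yesterday's orders into report.md."}]
    },
    {
      "type": "system.message",
      "content": [{"type": "text", "text": "Report all totals in USD."}]
    }
  ]
}
JSON
}

# Hypothetical helper: an outcome graded against an inline text rubric.
outcome_body() {
  cat <<'JSON'
{
  "initial_events": [
    {
      "type": "user.define_outcome",
      "description": "Compile yesterday's orders into report.md.",
      "rubric": {"type": "text", "content": "Every order appears exactly once."},
      "max_iterations": 5
    }
  ]
}
JSON
}
```

Since `initial_events` is a full replacement, either body would overwrite every event currently stored on the deployment.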
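
The three `resources` variants can be combined in one array. A minimal sketch, where `resources_body`, the repository URL, the branch name, and the instructions text are hypothetical, and the arguments are assumed to contain no characters that need JSON escaping.

```bash
# Hypothetical helper. Arguments: GitHub token, file ID, memory store ID.
# Assumes the arguments need no JSON escaping; the repository URL is a placeholder.
resources_body() {
  cat <<JSON
{
  "resources": [
    {
      "type": "github_repository",
      "url": "https://github.com/example-org/example-repo",
      "authorization_token": "$1",
      "checkout": {"type": "branch", "name": "main"}
    },
    {"type": "file", "file_id": "$2"},
    {
      "type": "memory_store",
      "memory_store_id": "$3",
      "access": "read_only",
      "instructions": "Consult this store for report formatting notes."
    }
  ]
}
JSON
}
```

No `mount_path` is set, so the defaults apply. Because the token is write-only and `resources` is a full replacement, a list copied from a response will lack `authorization_token`, so you will likely need to add it back for a private repository before resending.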
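
The documented limits on `schedule.expression` can be checked locally before sending a request. A rough sketch, not the server's validator: `check_cron` is a hypothetical helper that tests only length, field count, and the unsupported syntax listed above.

```bash
# Hypothetical pre-check; returns 0 if the expression passes, 1 otherwise.
check_cron() {
  # Schema limits: minLength 1, maxLength 256.
  if [ "${#1}" -lt 1 ] || [ "${#1}" -gt 256 ]; then
    echo "length must be 1 to 256" >&2
    return 1
  fi

  # Reject the special characters L, W, #, ? and @ shortcuts such as @daily.
  case $1 in
    *L* | *W* | *'#'* | *'?'* | *@*)
      echo "unsupported cron syntax: $1" >&2
      return 1
      ;;
  esac

  # Exactly five fields, which rules out seconds and year fields.
  fields=$(printf '%s\n' "$1" | awk '{ print NF }')
  if [ "$fields" -ne 5 ]; then
    echo "expected 5 fields, got $fields" >&2
    return 1
  fi
}

check_cron '0 9 * * 1-5' && echo "ok"  # prints ok
```

The check does not verify numeric ranges, and it also rejects names containing `L` or `W` (such as `JUL` or `WED`), so treat the API response as the final word.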

### Returns

- `BetaManagedAgentsDeployment object`

  A deployment is a configured instance of an agent. It binds the agent to everything needed to run it autonomously: an environment, credentials, initial events, and an optional schedule.

  - `type: "deployment"`

  - `id: string`

    Unique identifier for this deployment.

  - `agent: BetaManagedAgentsAgentReference`

    Reference to the agent this deployment runs, resolved to a concrete version.

    - `type: "agent"`

    - `id: string`

    - `version: number`

      format: int32

  - `archived_at: string or null`

    Time the deployment was archived. Null if not archived.

    format: date-time

  - `async_tools: BetaManagedAgentsSessionAsyncTools`

    Whether the agent can keep working and respond to messages while its tool calls run. Applies to each session created from this deployment.

    - `BetaManagedAgentsSessionAsyncToolsEnabled object`

      The agent can keep working while its tool calls run.

      - `type: "enabled"`

    - `BetaManagedAgentsSessionAsyncToolsDisabled object`

      The agent waits for the results of its tool calls before resuming work.

      - `type: "disabled"`

  - `created_at: string`

    Time the deployment was created.

    format: date-time

  - `description: string or null`

    Description of what the deployment does.

  - `environment_id: string`

    ID of the `environment` where sessions run.

  - `initial_events: array of BetaManagedAgentsDeploymentInitialEvent`

    Events sent to each session immediately after creation.

    - `BetaManagedAgentsDeploymentUserMessageEvent object`

      A user message sent to the session.

      - `type: "user.message"`

      - `content: array of BetaManagedAgentsTextBlock or BetaManagedAgentsImageBlock or BetaManagedAgentsDocumentBlock or BetaManagedAgentsRedactedBlock`

        Array of content blocks for the user message.

        - `BetaManagedAgentsTextBlock object`

          Regular text content.

          - `type: "text"`

          - `text: string`

            The text content.

            minLength: 1

        - `BetaManagedAgentsImageBlock object`

          Image content, specified directly as base64 data or referenced by URL or file ID.

          - `type: "image"`

          - `source: BetaManagedAgentsBase64ImageSource or BetaManagedAgentsURLImageSource or BetaManagedAgentsFileImageSource`

            The source of the image data.

            - `BetaManagedAgentsBase64ImageSource object`

              Base64-encoded image data.

              - `type: "base64"`

              - `data: string`

                Base64-encoded image data.

                minLength: 1

              - `media_type: string`

                MIME type of the image (e.g., "image/png", "image/jpeg", "image/gif", "image/webp").

                minLength: 1

            - `BetaManagedAgentsURLImageSource object`

              Image referenced by URL.

              - `type: "url"`

              - `url: string`

                URL of the image to fetch.

                minLength: 1

            - `BetaManagedAgentsFileImageSource object`

              Image referenced by file ID.

              - `type: "file"`

              - `file_id: string`

                ID of a previously uploaded file.

                minLength: 1

        - `BetaManagedAgentsDocumentBlock object`

          Document content, specified directly as base64 data or plain text, or referenced by URL or file ID.

          - `type: "document"`

          - `source: BetaManagedAgentsBase64DocumentSource or BetaManagedAgentsPlainTextDocumentSource or BetaManagedAgentsURLDocumentSource or BetaManagedAgentsFileDocumentSource`

            The source of the document data.

            - `BetaManagedAgentsBase64DocumentSource object`

              Base64-encoded document data.

              - `type: "base64"`

              - `data: string`

                Base64-encoded document data.

                minLength: 1

              - `media_type: string`

                MIME type of the document (e.g., "application/pdf").

                minLength: 1

            - `BetaManagedAgentsPlainTextDocumentSource object`

              Plain text document content.

              - `type: "text"`

              - `data: string`

                The plain text content.

                minLength: 1

              - `media_type: "text/plain"`

                MIME type of the text content. Must be "text/plain".

            - `BetaManagedAgentsURLDocumentSource object`

              Document referenced by URL.

              - `type: "url"`

              - `url: string`

                URL of the document to fetch.

                minLength: 1

            - `BetaManagedAgentsFileDocumentSource object`

              Document referenced by file ID.

              - `type: "file"`

              - `file_id: string`

                ID of a previously uploaded file.

                minLength: 1

          - `context: optional string or null`

            Additional context about the document for the model.

          - `title: optional string or null`

            The title of the document.

        - `BetaManagedAgentsRedactedBlock object`

          Placeholder for content withheld by Anthropic model policy.

          - `type: "redacted"`

    - `BetaManagedAgentsDeploymentUserDefineOutcomeEvent object`

      An outcome the agent should work toward. The agent begins work on receipt.

      - `type: "user.define_outcome"`

      - `description: string`

        What the agent should produce. This is the task specification.

      - `rubric: BetaManagedAgentsFileRubric or BetaManagedAgentsTextRubric`

        How to grade the outcome, given as inline text or as a file reference.

        - `BetaManagedAgentsFileRubric object`

          Rubric referenced by a file uploaded via the Files API.

          - `type: "file"`

          - `file_id: string`

            ID of the rubric file.

        - `BetaManagedAgentsTextRubric object`

          Rubric content provided inline as text.

          - `type: "text"`

          - `content: string`

            Rubric content, as plain text or Markdown. The grader treats it as freeform text.

      - `max_iterations: optional number or null`

        Maximum number of evaluate-and-revise cycles before giving up. Defaults to 3; maximum 20.

        format: int32

    - `BetaManagedAgentsDeploymentSystemMessageEvent object`

      Privileged context for the accompanying turn and all subsequent turns, appended to the session's system context as a `role: "system"` turn rather than replacing the top-level system prompt.

      - `type: "system.message"`

      - `content: array of BetaManagedAgentsSystemContentBlock`

        System content blocks to append. Text-only.

        - `type: "text"`

        - `text: string`

          The text content.

          minLength: 1

  - `metadata: map[string]`

    Arbitrary key-value metadata. Maximum 16 pairs.

  - `name: string`

    Human-readable name.

  - `paused_reason: BetaManagedAgentsDeploymentPausedReason or null`

    Why the deployment is paused. Non-null when `status` is `paused`; null otherwise.

    - `BetaManagedAgentsManualDeploymentPausedReason object`

      The caller invoked the pause endpoint on the deployment.

      - `type: "manual"`

    - `BetaManagedAgentsErrorDeploymentPausedReason object`

      A scheduled run failed with an error that automatically pauses the deployment.

      - `type: "error"`

      - `error: BetaManagedAgentsDeploymentPausedReasonErrorObject`

        The failed run's error.

        - `BetaManagedAgentsEnvironmentArchivedDeploymentPausedReasonErrorObject object`

          The deployment's environment was archived.

          - `type: "environment_archived_error"`

        - `BetaManagedAgentsAgentArchivedDeploymentPausedReasonErrorObject object`

          The deployment's agent was archived.

          - `type: "agent_archived_error"`

        - `BetaManagedAgentsEnvironmentNotFoundDeploymentPausedReasonErrorObject object`

          The deployment's environment no longer exists.

          - `type: "environment_not_found_error"`

        - `BetaManagedAgentsVaultNotFoundDeploymentPausedReasonErrorObject object`

          A vault referenced by the deployment no longer exists.

          - `type: "vault_not_found_error"`

        - `BetaManagedAgentsFileNotFoundDeploymentPausedReasonErrorObject object`

          A file resource referenced by the deployment no longer exists.

          - `type: "file_not_found_error"`

        - `BetaManagedAgentsSessionResourceNotFoundDeploymentPausedReasonErrorObject object`

          A referenced resource no longer exists and its kind was not reported.

          - `type: "session_resource_not_found_error"`

        - `BetaManagedAgentsWorkspaceArchivedDeploymentPausedReasonErrorObject object`

          The deployment's workspace was archived.

          - `type: "workspace_archived_error"`

        - `BetaManagedAgentsOrganizationDisabledDeploymentPausedReasonErrorObject object`

          The deployment's organization is disabled.

          - `type: "organization_disabled_error"`

        - `BetaManagedAgentsMemoryStoreArchivedDeploymentPausedReasonErrorObject object`

          A memory store referenced by the deployment is archived.

          - `type: "memory_store_archived_error"`

        - `BetaManagedAgentsSkillNotFoundDeploymentPausedReasonErrorObject object`

          A skill referenced by the deployment's agent no longer exists.

          - `type: "skill_not_found_error"`

        - `BetaManagedAgentsVaultArchivedDeploymentPausedReasonErrorObject object`

          A vault referenced by the deployment is archived.

          - `type: "vault_archived_error"`

        - `BetaManagedAgentsUnknownDeploymentPausedReasonErrorObject object`

          An unrecognized error auto-paused the deployment. A fallback variant; matches a run whose `error.type` is `unknown_error`.

          - `type: "unknown_error"`

        - `BetaManagedAgentsSelfHostedResourcesUnsupportedDeploymentPausedReasonErrorObject object`

          The deployment configures resources, but its environment is self-hosted and cannot mount them.

          - `type: "self_hosted_resources_unsupported_error"`

        - `BetaManagedAgentsMCPEgressBlockedDeploymentPausedReasonErrorObject object`

          An MCP server host used by the deployment's agent is blocked by the environment's network policy.

          - `type: "mcp_egress_blocked_error"`

  - `resources: array of BetaManagedAgentsSessionResourceConfig`

    Resources attached to sessions created from this deployment. Echoes the input, omitting write-only credentials.

    - `BetaManagedAgentsGitHubRepositoryResourceConfig object`

      A GitHub repository mounted into each session's container. The authorization token is write-only and never returned.

      - `type: "github_repository"`

      - `url: string`

        GitHub URL of the repository.

      - `checkout: optional BetaManagedAgentsBranchCheckout or BetaManagedAgentsCommitCheckout or null`

        Branch or commit to check out. Defaults to the repository's default branch.

        - `BetaManagedAgentsBranchCheckout object`

          - `type: "branch"`

          - `name: string`

            Branch name to check out.

            minLength: 1, maxLength: 255

        - `BetaManagedAgentsCommitCheckout object`

          - `type: "commit"`

          - `sha: string`

            Full commit SHA to check out.

            minLength: 7, maxLength: 64, pattern: ^[0-9a-fA-F]+$

      - `mount_path: optional string or null`

        Mount path in the container. Defaults to `/workspace/<repo-name>`.

    - `BetaManagedAgentsFileResourceConfig object`

      A file mounted into each session's container.

      - `type: "file"`

      - `file_id: string`

        ID of a previously uploaded file.

      - `mount_path: optional string or null`

        Mount path in the container. Defaults to `/mnt/session/uploads/<file_id>`.

    - `BetaManagedAgentsMemoryStoreResourceConfig object`

      A memory store attached to each session created from this deployment.

      - `type: "memory_store"`

      - `memory_store_id: string`

        The memory store ID (`memstore_...`). Must belong to the caller's organization and workspace.

      - `access: optional "read_write" or "read_only" or null`

        Access mode for the mounted store. Defaults to `read_write`. `read_only` mounts the store as a read-only filesystem.

        - `"read_write"`

        - `"read_only"`

      - `instructions: optional string or null`

        Per-attachment guidance for the agent on how to use this store. Rendered into the memory section of the system prompt. Maximum 4096 characters.

  - `schedule: BetaManagedAgentsSchedule or null`

    Recurring cron schedule. When set, the deployment runs on this schedule; null means it runs only when triggered manually. The cron variant includes computed timestamps: upcoming run times (`upcoming_runs_at`) and the last run (`last_run_at`).

    - `type: "cron"`

    - `expression: string`

      5-field POSIX cron expression: minute hour day-of-month month day-of-week (e.g., "0 9 * * 1-5" for weekdays at 9am). Day-of-week is 0-7 where 0 and 7 both mean Sunday. Extended cron syntax - seconds or year fields, and the special characters L, W, #, and ? - is not supported, nor are predefined shortcuts (@daily).

      minLength: 1, maxLength: 256

    - `timezone: string`

      IANA timezone identifier (e.g., "America/Los_Angeles", "UTC").

      minLength: 1

    - `last_run_at: optional string or null`

      Time the most recent scheduled run actually started. Null until a scheduled run completes; preserved after the deployment is archived. Manual runs do not update this field.

      format: date-time

    - `upcoming_runs_at: optional array of string`

      Up to 5 timestamps of upcoming cron occurrences. Non-empty for active and paused deployments (for a paused deployment, the list shows what the schedule would do if unpaused); empty once the deployment is archived (`archived_at` set). Each run is offset by a small per-schedule jitter, so it starts at or shortly after its listed time.

  - `status: BetaManagedAgentsDeploymentStatus`

    Computed status of the deployment: `active` or `paused`. Archived deployments report `active` with `archived_at` set.

    - `"active"`

      The deployment is active and can run sessions. Archived deployments also report this status; check `archived_at` to distinguish them.

    - `"paused"`

      The deployment is paused. Autonomous triggers are suppressed; manual runs are still permitted.

  - `updated_at: string`

    Time the deployment was last updated.

    format: date-time

  - `vault_ids: array of string`

    Vault IDs supplying stored credentials for sessions created from this deployment.

  - `budget: optional BetaManagedAgentsBudgetLimit or null`

    Spend ceiling applied to each session created from this deployment. Absent when no budget is set.

    - `type: "limit"`

    - `max_list_cost: BetaMonetaryAmount`

      Maximum list cost the session may accrue. List price is used regardless of any negotiated discount, so the cap is reached at or before the point where the actual charge would reach it.

      - `amount: string`

        Amount in minor units of the currency, as an integer decimal string with no leading zeros: "2500" is $25.00 and "50" is fifty cents. The value is a string rather than a number so that floating-point rounding never applies.

        maxLength: 19, pattern: ^(0|[1-9]\d*)$

      - `currency: BetaCurrency`

        Uppercase ISO 4217 currency code. `USD` is currently the only supported currency; the accepted set is closed and grows only when a new currency is priced.
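
The `budget.max_list_cost.amount` format can be produced without floating-point arithmetic by treating the digits as text. The following is a minimal sketch, assuming the input is a USD amount with either no decimals or exactly two; `usd_to_minor_units` and `budget_json` are hypothetical helper names.

```bash
# Hypothetical helper: convert a USD amount such as 25 or 25.00 into cents.
usd_to_minor_units() {
  # Assumption: whole dollars, optionally followed by exactly two decimals.
  printf '%s\n' "$1" | grep -Eqx '[0-9]+(\.[0-9]{2})?' || return 1
  case "$1" in
    *.*) digits="${1%.*}${1#*.}" ;;  # drop the decimal point
    *)   digits="${1}00" ;;          # append two zero cents digits
  esac
  # Strip leading zeros, but keep a single "0" for a zero amount.
  digits=$(printf '%s\n' "$digits" | sed -E 's/^0+([0-9])/\1/')
  # Enforce the documented maxLength of 19.
  [ "${#digits}" -le 19 ] || return 1
  printf '%s\n' "$digits"
}

# Hypothetical helper: print a budget object in the shape documented above.
budget_json() {
  amount=$(usd_to_minor_units "$1") || return 1
  printf '{"type":"limit","max_list_cost":{"amount":"%s","currency":"USD"}}\n' "$amount"
}

budget_json 25.00
# {"type":"limit","max_list_cost":{"amount":"2500","currency":"USD"}}
```

Stripping leading zeros turns `0.50` into `50`, which satisfies the `^(0|[1-9]\d*)$` pattern.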

### Example

```bash
curl https://api.anthropic.com/v1/deployments/$DEPLOYMENT_ID \
    -H 'Content-Type: application/json' \
    -H 'anthropic-version: 2026-10-21' \
    -H 'anthropic-beta: managed-agents-2026-04-01' \
    -H "Authorization: Bearer $ANTHROPIC_API_KEY" \
    -d '{
          "schedule": {
            "expression": "0 9 * * 1-5",
            "timezone": "America/Los_Angeles",
            "type": "cron"
          }
        }'
```
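
A local shape check can catch unsupported cron syntax before a request like the one above is sent. This is a minimal sketch, not the server's validation: `looks_like_supported_cron` is a hypothetical name.

```bash
# Hypothetical pre-check for schedule.expression.
looks_like_supported_cron() {
  # Enforce the documented length limits (1 to 256 characters).
  [ -n "$1" ] && [ "${#1}" -le 256 ] || return 1
  # Each field must avoid the unsupported special characters L, W, #, and ?.
  field='[^ LW#?]+'
  # Require exactly five space-separated fields (no seconds or year field,
  # and no shortcuts such as @daily).
  printf '%s\n' "$1" | grep -Eqx "$field( +$field){4}"
}

for candidate in "0 9 * * 1-5" "@daily" "0 0 9 * * 1-5" "0 9 L * *"; do
  if looks_like_supported_cron "$candidate"; then
    printf 'ok:       %s\n' "$candidate"
  else
    printf 'rejected: %s\n' "$candidate"
  fi
done
```

The check covers shape only. It does not verify value ranges (for example, day-of-week 0-7), so the API response remains the final word on whether an expression is accepted.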

#### Response (200)

```json
{
  "id": "depl_011CZkZcDH3vPqd7xnEfwTai",
  "agent": {
    "id": "agent_011CZkYpogX7uDKUyvBTophP",
    "type": "agent",
    "version": 1
  },
  "archived_at": null,
  "async_tools": {
    "type": "disabled"
  },
  "created_at": "2026-03-15T10:00:00Z",
  "description": "Compiles yesterday's orders into a report every weekday morning.",
  "environment_id": "env_011CZkZ9X2dpNyB7HsEFoRfW",
  "initial_events": [
    {
      "content": [
        {
          "text": "Compile yesterday's orders into report.md.",
          "type": "text"
        }
      ],
      "type": "user.message"
    }
  ],
  "metadata": {},
  "name": "Daily order report",
  "paused_reason": null,
  "resources": [],
  "schedule": {
    "expression": "0 9 * * 1-5",
    "timezone": "America/Los_Angeles",
    "type": "cron",
    "last_run_at": "2026-03-16T16:00:09Z",
    "upcoming_runs_at": [
      "2026-03-17T16:00:00Z",
      "2026-03-18T16:00:00Z"
    ]
  },
  "status": "active",
  "type": "deployment",
  "updated_at": "2026-03-15T10:00:00Z",
  "vault_ids": [
    "vlt_011CZkZDLs7fYzm1hXNPeRjv"
  ],
  "budget": {
    "max_list_cost": {
      "amount": "2500",
      "currency": "USD"
    },
    "type": "limit"
  }
}
```
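
Because archived deployments also report `status: "active"`, a client reading a response like this one needs `archived_at` as well as `status`. The following minimal sketch combines the fields; `deployment_state` is a hypothetical helper, and it assumes JSON nulls are passed in as the literal string `null`.

```bash
# Hypothetical helper. Arguments: status, archived_at, pause reason type.
# Assumption: JSON null values arrive as the literal string "null".
deployment_state() {
  if [ "$2" != "null" ]; then
    # Check archived_at first: archived deployments still report "active".
    echo "archived"
  elif [ "$1" = "paused" ]; then
    # paused_reason is non-null whenever status is "paused".
    echo "paused ($3)"
  else
    echo "active"
  fi
}

deployment_state active null null                  # active
deployment_state paused null manual                # paused (manual)
deployment_state active 2026-03-20T10:00:00Z null  # archived (hypothetical timestamp)
```

If `jq` is available, `jq -r '.status, .archived_at, (.paused_reason.error.type // .paused_reason.type)'` prints the three values from a response body, preferring the specific error type when the pause was automatic.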

### Example (Claude Platform on AWS)

```bash
curl https://aws-external-anthropic.$AWS_REGION.api.aws/v1/deployments/$DEPLOYMENT_ID \
    -H 'Content-Type: application/json' \
    -H 'anthropic-version: 2026-10-21' \
    -H 'anthropic-beta: managed-agents-2026-04-01' \
    --aws-sigv4 "aws:amz:$AWS_REGION:aws-external-anthropic" \
    --user "$AWS_ACCESS_KEY_ID:$AWS_SECRET_ACCESS_KEY" \
    -H "x-amz-security-token: $AWS_SESSION_TOKEN" \
    -H "anthropic-workspace-id: $ANTHROPIC_AWS_WORKSPACE_ID" \
    -d '{
          "schedule": {
            "expression": "0 9 * * 1-5",
            "timezone": "America/Los_Angeles",
            "type": "cron"
          }
        }'
```

### Example (Google Cloud, Anthropic managed)

```bash
curl https://claude.googleapis.com/v1/projects/$ANTHROPIC_GOOGLE_CLOUD_PROJECT/locations/global/workspaces/$ANTHROPIC_GOOGLE_CLOUD_WORKSPACE_ID/invoke/v1/deployments/$DEPLOYMENT_ID \
    -H 'Content-Type: application/json' \
    -H 'anthropic-version: 2026-10-21' \
    -H 'anthropic-beta: managed-agents-2026-04-01' \
    -H "Authorization: Bearer $(gcloud auth application-default print-access-token)" \
    -d '{
          "schedule": {
            "expression": "0 9 * * 1-5",
            "timezone": "America/Los_Angeles",
            "type": "cron"
          }
        }'
```
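
The three examples above send the same body and differ in base URL, authentication, and how the workspace is selected. A script that targets more than one platform could centralize the URL, as in this minimal sketch; `deployments_url` and the platform labels `anthropic`, `aws`, and `gcp` are hypothetical, while the URLs and environment variables come from the examples.

```bash
# Hypothetical helper: print the deployments URL for a platform label.
deployments_url() {
  case "$1" in
    anthropic)
      echo "https://api.anthropic.com/v1/deployments" ;;
    aws)
      # The region is part of the hostname.
      echo "https://aws-external-anthropic.$AWS_REGION.api.aws/v1/deployments" ;;
    gcp)
      # The project and workspace are part of the path.
      echo "https://claude.googleapis.com/v1/projects/$ANTHROPIC_GOOGLE_CLOUD_PROJECT/locations/global/workspaces/$ANTHROPIC_GOOGLE_CLOUD_WORKSPACE_ID/invoke/v1/deployments" ;;
    *)
      echo "unknown platform: $1" >&2
      return 1 ;;
  esac
}

deployments_url anthropic  # https://api.anthropic.com/v1/deployments
```

Append `/$DEPLOYMENT_ID` to the result to address a single deployment. Authentication flags still have to match the platform, as shown in each example.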

## Archive Deployment

**POST** `/v1/deployments/{deployment_id}/archive`

Archive Deployment

### Path parameters

- `deployment_id: string`

  Unique identifier of the deployment to archive.

### Headers

- `"anthropic-version": optional string`

  The version of the Claude API you want to use.

  Read more about versioning and our version history [here](https://platform.claude.com/docs/en/api/versioning?sdk=http).

- `"anthropic-beta": optional array of AnthropicBeta`

  This endpoint is in beta: requests must send `managed-agents-2026-04-01` in this header.

  - `string`

  - `"computer-use-2024-10-22"`

  - `"computer-use-2025-01-24"`

  - `"output-128k-2025-02-19"`

  - `"mcp-client-2025-04-04"`

  - `"mcp-client-2025-11-20"`

  - `"dev-full-thinking-2025-05-14"`

  - `"interleaved-thinking-2025-05-14"`

  - `"code-execution-2025-05-22"`

  - `"context-1m-2025-08-07"`

  - `"context-management-2025-06-27"`

  - `"model-context-window-exceeded-2025-08-26"`

  - `"fast-mode-2026-02-01"`

  - `"output-300k-2026-03-24"`

  - `"user-profiles-2026-03-24"`

  - `"user-profiles-2026-08-18"`

  - `"user-profiles-2026-09-04"`

  - `"advisor-tool-2026-03-01"`

  - `"managed-agents-2026-04-01"`

  - `"dreaming-2026-04-21"`

  - `"thinking-token-count-2026-05-13"`

  - `"server-side-fallback-2026-06-01"`

  - `"server-side-fallback-2026-07-01"`

  - `"fallback-credit-2026-06-01"`

  - `"fallback-credit-2026-07-01"`

  - `"agent-memory-2026-07-22"`

  - `"mid-conversation-tool-changes-2026-07-01"`

  - `"compact-2026-01-12"`

  - `"computer-use-2025-11-24"`

  - `"mcp-tunnels-2026-06-22"`

  - `"structured-outputs-2025-11-13"`

  - `"task-budgets-2026-03-13"`

  - `"thinking-display-updates-2026-08-18"`

  - `"mid-conversation-output-config-2026-07-01"`

  - `"thinking-binding-controls-2026-08-01"`

  - `"mid-conversation-system-clear-at-2026-08-21"`

  - `"compact-2026-09-04"`

  - `"inline-tools-2026-09-15"`

  - `"mcp-client-2026-09-15"`

  - `"ce-plugins-2026-09-01"`

  - `"spend-limit-reads-2026-09-26"`

  - `"telemetry-destinations-2026-08-11"`

  - `"webhooks-2026-10-07"`

  - `"admin-user-sign-out-2026-10-08"`

  - `"message-threads-2026-08-12"`

  - `"analytics-usage-cost-2026-08-24"`

  - `"experimental-claude-tag-2026-10-21"`

  - `"admin-ip-allowlist-2026-10-22"`

  - `"ce-claude-code-managed-settings-2026-10-06"`

  - `"ce-connectors-2026-09-16"`

  - `"ce-project-tags-2026-10-09"`

  - `"efs-2026-10-01"`

  - `"google-managed-data-controls-2026-09-01"`

  - `"mcp-client-2026-11-21"`

  - `"platform-efs-attestation-2026-11-05"`

  - `"resumption-2026-10-08"`

  - `"thinking-display-titles-2026-12-01"`

  - `"user-profiles-billing-2026-10-01"`

- `"anthropic-workspace-id": optional string`

  Optional header to select the Workspace for this request. The value is a Workspace ID (for example, `wrkspc_011CZkZaBF1tNoB5wlCeusgy`).

  Only needed for credentials that can act on more than one Workspace. A credential that belongs to a specific Workspace may omit it; if sent, it must match that Workspace.
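
The headers above can be combined into a request that always sends the required beta value and adds `anthropic-workspace-id` only when needed. This is a minimal sketch: `archive_deployment` and `ANTHROPIC_WORKSPACE_ID` are hypothetical names, and the version value and `Authorization` header match the other examples on this page.

```bash
# Hypothetical wrapper. Argument: ID of the deployment to archive.
archive_deployment() {
  deployment_id=$1
  # Reuse the function's positional parameters as a list of optional curl flags.
  set --
  # ANTHROPIC_WORKSPACE_ID is a hypothetical variable; set it only for
  # credentials that can act on more than one Workspace.
  if [ -n "${ANTHROPIC_WORKSPACE_ID:-}" ]; then
    set -- -H "anthropic-workspace-id: $ANTHROPIC_WORKSPACE_ID"
  fi
  # No request body is sent, so -X POST sets the method explicitly.
  # Version and auth header match this page's other examples.
  curl -X POST "https://api.anthropic.com/v1/deployments/$deployment_id/archive" \
      -H 'Content-Length: 0' \
      -H 'anthropic-version: 2026-10-21' \
      -H 'anthropic-beta: managed-agents-2026-04-01' \
      -H "Authorization: Bearer $ANTHROPIC_API_KEY" \
      "$@"
}
```

Call it as `archive_deployment "$DEPLOYMENT_ID"`. To confirm the result, check `archived_at` in the response rather than `status`.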

### Returns

- `BetaManagedAgentsDeployment object`

  A deployment is a configured instance of an agent. It binds the agent to everything needed to run it autonomously: an environment, credentials, initial events, and an optional schedule.

  - `type: "deployment"`

  - `id: string`

    Unique identifier for this deployment.

  - `agent: BetaManagedAgentsAgentReference`

    Reference to the agent this deployment runs, resolved to a concrete version.

    - `type: "agent"`

    - `id: string`

    - `version: number`

      format: int32

  - `archived_at: string or null`

    Time the deployment was archived. Null if not archived.

    format: date-time

  - `async_tools: BetaManagedAgentsSessionAsyncTools`

    Whether the agent can keep working and respond to messages while its tool calls run. Applies to each session created from this deployment.

    - `BetaManagedAgentsSessionAsyncToolsEnabled object`

      The agent can keep working while its tool calls run.

      - `type: "enabled"`

    - `BetaManagedAgentsSessionAsyncToolsDisabled object`

      The agent waits for the results of its tool calls before resuming work.

      - `type: "disabled"`

  - `created_at: string`

    Time the deployment was created.

    format: date-time

  - `description: string or null`

    Description of what the deployment does.

  - `environment_id: string`

    ID of the `environment` where sessions run.

  - `initial_events: array of BetaManagedAgentsDeploymentInitialEvent`

    Events sent to each session immediately after creation.

    - `BetaManagedAgentsDeploymentUserMessageEvent object`

      A user message sent to the session.

      - `type: "user.message"`

      - `content: array of BetaManagedAgentsTextBlock or BetaManagedAgentsImageBlock or BetaManagedAgentsDocumentBlock or BetaManagedAgentsRedactedBlock`

        Array of content blocks for the user message.

        - `BetaManagedAgentsTextBlock object`

          Regular text content.

          - `type: "text"`

          - `text: string`

            The text content.

            minLength: 1

        - `BetaManagedAgentsImageBlock object`

          Image content, specified directly as base64 data or referenced by URL or file ID.

          - `type: "image"`

          - `source: BetaManagedAgentsBase64ImageSource or BetaManagedAgentsURLImageSource or BetaManagedAgentsFileImageSource`

            The source of the image data.

            - `BetaManagedAgentsBase64ImageSource object`

              Base64-encoded image data.

              - `type: "base64"`

              - `data: string`

                Base64-encoded image data.

                minLength: 1

              - `media_type: string`

                MIME type of the image (e.g., "image/png", "image/jpeg", "image/gif", "image/webp").

                minLength: 1

            - `BetaManagedAgentsURLImageSource object`

              Image referenced by URL.

              - `type: "url"`

              - `url: string`

                URL of the image to fetch.

                minLength: 1

            - `BetaManagedAgentsFileImageSource object`

              Image referenced by file ID.

              - `type: "file"`

              - `file_id: string`

                ID of a previously uploaded file.

                minLength: 1

        - `BetaManagedAgentsDocumentBlock object`

          Document content, specified directly as base64 data or plain text, or referenced by URL or file ID.

          - `type: "document"`

          - `source: BetaManagedAgentsBase64DocumentSource or BetaManagedAgentsPlainTextDocumentSource or BetaManagedAgentsURLDocumentSource or BetaManagedAgentsFileDocumentSource`

            The source of the document data.

            - `BetaManagedAgentsBase64DocumentSource object`

              Base64-encoded document data.

              - `type: "base64"`

              - `data: string`

                Base64-encoded document data.

                minLength: 1

              - `media_type: string`

                MIME type of the document (e.g., "application/pdf").

                minLength: 1

            - `BetaManagedAgentsPlainTextDocumentSource object`

              Plain text document content.

              - `type: "text"`

              - `data: string`

                The plain text content.

                minLength: 1

              - `media_type: "text/plain"`

                MIME type of the text content. Must be "text/plain".

            - `BetaManagedAgentsURLDocumentSource object`

              Document referenced by URL.

              - `type: "url"`

              - `url: string`

                URL of the document to fetch.

                minLength: 1

            - `BetaManagedAgentsFileDocumentSource object`

              Document referenced by file ID.

              - `type: "file"`

              - `file_id: string`

                ID of a previously uploaded file.

                minLength: 1

          - `context: optional string or null`

            Additional context about the document for the model.

          - `title: optional string or null`

            The title of the document.

        - `BetaManagedAgentsRedactedBlock object`

          Placeholder for content withheld by Anthropic model policy.

          - `type: "redacted"`

    - `BetaManagedAgentsDeploymentUserDefineOutcomeEvent object`

      An outcome the agent should work toward. The agent begins work on receipt.

      - `type: "user.define_outcome"`

      - `description: string`

        What the agent should produce. This is the task specification.

      - `rubric: BetaManagedAgentsFileRubric or BetaManagedAgentsTextRubric`

        How to grade the outcome, given as inline text or as a file reference.

        - `BetaManagedAgentsFileRubric object`

          Rubric referenced by a file uploaded via the Files API.

          - `type: "file"`

          - `file_id: string`

            ID of the rubric file.

        - `BetaManagedAgentsTextRubric object`

          Rubric content provided inline as text.

          - `type: "text"`

          - `content: string`

            Rubric content, as plain text or Markdown. The grader treats it as freeform text.

      - `max_iterations: optional number or null`

        Maximum number of evaluate-and-revise cycles before giving up. Defaults to 3; maximum 20.

        format: int32

    - `BetaManagedAgentsDeploymentSystemMessageEvent object`

      Privileged context for the accompanying turn and all subsequent turns, appended to the session's system context as a `role: "system"` turn rather than replacing the top-level system prompt.

      - `type: "system.message"`

      - `content: array of BetaManagedAgentsSystemContentBlock`

        System content blocks to append. Text-only.

        - `type: "text"`

        - `text: string`

          The text content.

          minLength: 1

  - `metadata: map[string]`

    Arbitrary key-value metadata. Maximum 16 pairs.

  - `name: string`

    Human-readable name.

  - `paused_reason: BetaManagedAgentsDeploymentPausedReason or null`

    Why the deployment is paused. Non-null when `status` is `paused`; null otherwise.

    - `BetaManagedAgentsManualDeploymentPausedReason object`

      The caller invoked the pause endpoint on the deployment.

      - `type: "manual"`

    - `BetaManagedAgentsErrorDeploymentPausedReason object`

      A scheduled run failed with an error that automatically pauses the deployment.

      - `type: "error"`

      - `error: BetaManagedAgentsDeploymentPausedReasonErrorObject`

        The failed run's error.

        - `BetaManagedAgentsEnvironmentArchivedDeploymentPausedReasonErrorObject object`

          The deployment's environment was archived.

          - `type: "environment_archived_error"`

        - `BetaManagedAgentsAgentArchivedDeploymentPausedReasonErrorObject object`

          The deployment's agent was archived.

          - `type: "agent_archived_error"`

        - `BetaManagedAgentsEnvironmentNotFoundDeploymentPausedReasonErrorObject object`

          The deployment's environment no longer exists.

          - `type: "environment_not_found_error"`

        - `BetaManagedAgentsVaultNotFoundDeploymentPausedReasonErrorObject object`

          A vault referenced by the deployment no longer exists.

          - `type: "vault_not_found_error"`

        - `BetaManagedAgentsFileNotFoundDeploymentPausedReasonErrorObject object`

          A file resource referenced by the deployment no longer exists.

          - `type: "file_not_found_error"`

        - `BetaManagedAgentsSessionResourceNotFoundDeploymentPausedReasonErrorObject object`

          A referenced resource no longer exists and its kind was not reported.

          - `type: "session_resource_not_found_error"`

        - `BetaManagedAgentsWorkspaceArchivedDeploymentPausedReasonErrorObject object`

          The deployment's workspace was archived.

          - `type: "workspace_archived_error"`

        - `BetaManagedAgentsOrganizationDisabledDeploymentPausedReasonErrorObject object`

          The deployment's organization is disabled.

          - `type: "organization_disabled_error"`

        - `BetaManagedAgentsMemoryStoreArchivedDeploymentPausedReasonErrorObject object`

          A memory store referenced by the deployment is archived.

          - `type: "memory_store_archived_error"`

        - `BetaManagedAgentsSkillNotFoundDeploymentPausedReasonErrorObject object`

          A skill referenced by the deployment's agent no longer exists.

          - `type: "skill_not_found_error"`

        - `BetaManagedAgentsVaultArchivedDeploymentPausedReasonErrorObject object`

          A vault referenced by the deployment is archived.

          - `type: "vault_archived_error"`

        - `BetaManagedAgentsUnknownDeploymentPausedReasonErrorObject object`

          An unrecognized error auto-paused the deployment. A fallback variant; matches a run whose `error.type` is `unknown_error`.

          - `type: "unknown_error"`

        - `BetaManagedAgentsSelfHostedResourcesUnsupportedDeploymentPausedReasonErrorObject object`

          The deployment configures resources, but its environment is self-hosted and cannot mount them.

          - `type: "self_hosted_resources_unsupported_error"`

        - `BetaManagedAgentsMCPEgressBlockedDeploymentPausedReasonErrorObject object`

          An MCP server host used by the deployment's agent is blocked by the environment's network policy.

          - `type: "mcp_egress_blocked_error"`

  - `resources: array of BetaManagedAgentsSessionResourceConfig`

    Resources attached to sessions created from this deployment. Echoes the input, omitting write-only credentials.

    - `BetaManagedAgentsGitHubRepositoryResourceConfig object`

      A GitHub repository mounted into each session's container. The authorization token is write-only and never returned.

      - `type: "github_repository"`

      - `url: string`

        GitHub URL of the repository.

      - `checkout: optional BetaManagedAgentsBranchCheckout or BetaManagedAgentsCommitCheckout or null`

        Branch or commit to check out. Defaults to the repository's default branch.

        - `BetaManagedAgentsBranchCheckout object`

          - `type: "branch"`

          - `name: string`

            Branch name to check out.

            minLength: 1, maxLength: 255

        - `BetaManagedAgentsCommitCheckout object`

          - `type: "commit"`

          - `sha: string`

            Full commit SHA to check out.

            minLength: 7, maxLength: 64, pattern: ^[0-9a-fA-F]+$

      - `mount_path: optional string or null`

        Mount path in the container. Defaults to `/workspace/<repo-name>`.

    - `BetaManagedAgentsFileResourceConfig object`

      A file mounted into each session's container.

      - `type: "file"`

      - `file_id: string`

        ID of a previously uploaded file.

      - `mount_path: optional string or null`

        Mount path in the container. Defaults to `/mnt/session/uploads/<file_id>`.

    - `BetaManagedAgentsMemoryStoreResourceConfig object`

      A memory store attached to each session created from this deployment.

      - `type: "memory_store"`

      - `memory_store_id: string`

        The memory store ID (`memstore_...`). Must belong to the caller's organization and workspace.

      - `access: optional "read_write" or "read_only" or null`

        Access mode for the mounted store. Defaults to `read_write`. `read_only` mounts the store as a read-only filesystem.

        - `"read_write"`

        - `"read_only"`

      - `instructions: optional string or null`

        Per-attachment guidance for the agent on how to use this store. Rendered into the memory section of the system prompt. Maximum 4096 characters.

  - `schedule: BetaManagedAgentsSchedule or null`

    Recurring cron schedule. When set, the deployment runs on this schedule; null means it runs only when triggered manually. The cron variant includes computed timestamps (next fire times, last run).

    - `type: "cron"`

    - `expression: string`

      5-field POSIX cron expression: minute hour day-of-month month day-of-week (e.g., `0 9 * * 1-5` for weekdays at 9am). Day-of-week is 0-7, where 0 and 7 both mean Sunday. Extended cron syntax (seconds or year fields, and the special characters `L`, `W`, `#`, and `?`) is not supported, nor are predefined shortcuts such as `@daily`.

      minLength: 1, maxLength: 256

    - `timezone: string`

      IANA timezone identifier (e.g., "America/Los_Angeles", "UTC").

      minLength: 1

    - `last_run_at: optional string or null`

      Time the most recent scheduled run actually started. Null until one completes; preserved after the deployment is archived. Manual runs do not update this.

      format: date-time

    - `upcoming_runs_at: optional array of string`

      Up to 5 timestamps of upcoming cron occurrences. Non-empty for active and paused deployments (for a paused deployment, it reflects what the schedule would do if unpaused); empty once the deployment is archived (`archived_at` set). Each fire is offset by a small per-schedule jitter, so a run starts at or shortly after its listed time.

  - `status: BetaManagedAgentsDeploymentStatus`

    Computed status of the deployment: `active` or `paused`. Archived deployments report `active` with `archived_at` set.

    - `"active"`

      The deployment is active and can run sessions. Archived deployments also report this status; check `archived_at` to distinguish them.

    - `"paused"`

      The deployment is paused. Autonomous triggers are suppressed; manual runs are still permitted.

  - `updated_at: string`

    Time the deployment was last updated.

    format: date-time

  - `vault_ids: array of string`

    Vault IDs supplying stored credentials for sessions created from this deployment.

  - `budget: optional BetaManagedAgentsBudgetLimit or null`

    Spend ceiling applied to each session created from this deployment. Absent when no budget is set.

    - `type: "limit"`

    - `max_list_cost: BetaMonetaryAmount`

      Maximum list cost the session may accrue. List price is used regardless of any negotiated discount, so the cap takes effect at or before the point where the actual charge reaches this amount.

      - `amount: string`

        Amount in minor units of the currency, as an integer decimal string with no leading zeros: "2500" is $25.00 and "50" is fifty cents. The value is a string rather than a number so that no floating-point rounding is ever applied.

        maxLength: 19, pattern: ^(0|[1-9]\d*)$

      - `currency: BetaCurrency`

        Uppercase ISO 4217 currency code. Only `USD` is currently supported; the accepted set is closed and grows only when a new currency is priced.
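
The string-encoded `schedule.expression` and `budget.max_list_cost.amount` fields can be checked or displayed on the client side. The following is a minimal sketch: `is_basic_cron` and `format_usd` are hypothetical helper names, and the cron check covers shape only (not value ranges).

```bash
# Hypothetical helper: succeeds if $1 is at most 256 characters and has exactly
# five space-separated fields, none containing L, W, # or ?
# This rejects seconds/year fields, L, W, #, ? and shortcuts such as @daily.
is_basic_cron() {
  [ "${#1}" -le 256 ] &&
    printf '%s\n' "$1" | grep -Eq '^[^ LW#?]+( +[^ LW#?]+){4}$'
}

# Hypothetical helper: prints a USD minor-unit string as dollars and cents.
# Fails if $1 has leading zeros, non-digits, or more than 19 digits.
format_usd() {
  amount=$1
  printf '%s\n' "$amount" | grep -Eq '^(0|[1-9][0-9]{0,18})$' || return 1
  # Left-pad to three digits so there is always a dollar digit and two cent digits.
  while [ "${#amount}" -lt 3 ]; do amount="0$amount"; done
  dollars=${amount%??}
  cents=${amount#"$dollars"}
  printf '$%s.%s\n' "$dollars" "$cents"
}

if is_basic_cron '0 9 * * 1-5'; then echo 'shape ok'; fi
format_usd 2500  # prints $25.00
format_usd 50    # prints $0.50
```

`format_usd` uses only string operations because a 19-digit amount can exceed the range of signed 64-bit shell arithmetic.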

### Example

```bash
curl https://api.anthropic.com/v1/deployments/$DEPLOYMENT_ID/archive \
    -X POST \
    -H 'Content-Length: 0' \
    -H 'anthropic-version: 2026-10-21' \
    -H 'anthropic-beta: managed-agents-2026-04-01' \
    -H "Authorization: Bearer $ANTHROPIC_API_KEY"
```

#### Response (200)

```json
{
  "id": "depl_011CZkZcDH3vPqd7xnEfwTai",
  "agent": {
    "id": "agent_011CZkYpogX7uDKUyvBTophP",
    "type": "agent",
    "version": 1
  },
  "archived_at": null,
  "async_tools": {
    "type": "disabled"
  },
  "created_at": "2026-03-15T10:00:00Z",
  "description": "Compiles yesterday's orders into a report every weekday morning.",
  "environment_id": "env_011CZkZ9X2dpNyB7HsEFoRfW",
  "initial_events": [
    {
      "content": [
        {
          "text": "Compile yesterday's orders into report.md.",
          "type": "text"
        }
      ],
      "type": "user.message"
    }
  ],
  "metadata": {},
  "name": "Daily order report",
  "paused_reason": null,
  "resources": [],
  "schedule": {
    "expression": "0 9 * * 1-5",
    "timezone": "America/Los_Angeles",
    "type": "cron",
    "last_run_at": "2026-03-16T16:00:09Z",
    "upcoming_runs_at": [
      "2026-03-17T16:00:00Z",
      "2026-03-18T16:00:00Z"
    ]
  },
  "status": "active",
  "type": "deployment",
  "updated_at": "2026-03-15T10:00:00Z",
  "vault_ids": [
    "vlt_011CZkZDLs7fYzm1hXNPeRjv"
  ],
  "budget": {
    "max_list_cost": {
      "amount": "2500",
      "currency": "USD"
    },
    "type": "limit"
  }
}
```
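
Because archived deployments report `status: "active"`, `status` alone cannot tell a live deployment from an archived one. One way to combine the two fields is sketched here; `deployment_state`, the `archived` label, and the `response.json` file name are illustrative assumptions, not part of the API.

```bash
# Hypothetical helper: $1 is `status`, $2 is `archived_at`.
# A JSON null is expected as the literal text "null" (as `jq -r` prints it).
deployment_state() {
  dep_status=$1
  dep_archived_at=$2
  if [ -n "$dep_archived_at" ] && [ "$dep_archived_at" != "null" ]; then
    # "archived" is a client-side label; the API itself reports "active" here.
    echo archived
  else
    echo "$dep_status"
  fi
}

# With jq and a saved response (response.json is a hypothetical file name):
#   deployment_state "$(jq -r .status response.json)" "$(jq -r .archived_at response.json)"
deployment_state active null                  # prints active
deployment_state active 2026-03-16T18:00:00Z  # prints archived
```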

### Example (Claude Platform on AWS)

```bash
curl https://aws-external-anthropic.$AWS_REGION.api.aws/v1/deployments/$DEPLOYMENT_ID/archive \
    -X POST \
    -H 'anthropic-version: 2026-10-21' \
    -H 'anthropic-beta: managed-agents-2026-04-01' \
    --aws-sigv4 "aws:amz:$AWS_REGION:aws-external-anthropic" \
    --user "$AWS_ACCESS_KEY_ID:$AWS_SECRET_ACCESS_KEY" \
    -H "x-amz-security-token: $AWS_SESSION_TOKEN" \
    -H "anthropic-workspace-id: $ANTHROPIC_AWS_WORKSPACE_ID"
```

### Example (Google Cloud, Anthropic managed)

```bash
curl https://claude.googleapis.com/v1/projects/$ANTHROPIC_GOOGLE_CLOUD_PROJECT/locations/global/workspaces/$ANTHROPIC_GOOGLE_CLOUD_WORKSPACE_ID/invoke/v1/deployments/$DEPLOYMENT_ID/archive \
    -X POST \
    -H 'Content-Length: 0' \
    -H 'anthropic-version: 2026-10-21' \
    -H 'anthropic-beta: managed-agents-2026-04-01' \
    -H "Authorization: Bearer $(gcloud auth application-default print-access-token)"
```

## Run Deployment Now

**POST** `/v1/deployments/{deployment_id}/run`

Run the deployment immediately and return the resulting run record.

### Path parameters

- `deployment_id: string`

  Unique identifier of the deployment to run.

### Headers

- `"anthropic-version": optional string`

  The version of the Claude API you want to use.

  Read more about versioning and our version history [here](https://platform.claude.com/docs/en/api/versioning?sdk=http).

- `"anthropic-beta": optional array of AnthropicBeta`

  This endpoint is in beta: requests must send `managed-agents-2026-04-01` in this header.

  - `string`

  - `"computer-use-2024-10-22"`

  - `"computer-use-2025-01-24"`

  - `"output-128k-2025-02-19"`

  - `"mcp-client-2025-04-04"`

  - `"mcp-client-2025-11-20"`

  - `"dev-full-thinking-2025-05-14"`

  - `"interleaved-thinking-2025-05-14"`

  - `"code-execution-2025-05-22"`

  - `"context-1m-2025-08-07"`

  - `"context-management-2025-06-27"`

  - `"model-context-window-exceeded-2025-08-26"`

  - `"fast-mode-2026-02-01"`

  - `"output-300k-2026-03-24"`

  - `"user-profiles-2026-03-24"`

  - `"user-profiles-2026-08-18"`

  - `"user-profiles-2026-09-04"`

  - `"advisor-tool-2026-03-01"`

  - `"managed-agents-2026-04-01"`

  - `"dreaming-2026-04-21"`

  - `"thinking-token-count-2026-05-13"`

  - `"server-side-fallback-2026-06-01"`

  - `"server-side-fallback-2026-07-01"`

  - `"fallback-credit-2026-06-01"`

  - `"fallback-credit-2026-07-01"`

  - `"agent-memory-2026-07-22"`

  - `"mid-conversation-tool-changes-2026-07-01"`

  - `"compact-2026-01-12"`

  - `"computer-use-2025-11-24"`

  - `"mcp-tunnels-2026-06-22"`

  - `"structured-outputs-2025-11-13"`

  - `"task-budgets-2026-03-13"`

  - `"thinking-display-updates-2026-08-18"`

  - `"mid-conversation-output-config-2026-07-01"`

  - `"thinking-binding-controls-2026-08-01"`

  - `"mid-conversation-system-clear-at-2026-08-21"`

  - `"compact-2026-09-04"`

  - `"inline-tools-2026-09-15"`

  - `"mcp-client-2026-09-15"`

  - `"ce-plugins-2026-09-01"`

  - `"spend-limit-reads-2026-09-26"`

  - `"telemetry-destinations-2026-08-11"`

  - `"webhooks-2026-10-07"`

  - `"admin-user-sign-out-2026-10-08"`

  - `"message-threads-2026-08-12"`

  - `"analytics-usage-cost-2026-08-24"`

  - `"experimental-claude-tag-2026-10-21"`

  - `"admin-ip-allowlist-2026-10-22"`

  - `"ce-claude-code-managed-settings-2026-10-06"`

  - `"ce-connectors-2026-09-16"`

  - `"ce-project-tags-2026-10-09"`

  - `"efs-2026-10-01"`

  - `"google-managed-data-controls-2026-09-01"`

  - `"mcp-client-2026-11-21"`

  - `"platform-efs-attestation-2026-11-05"`

  - `"resumption-2026-10-08"`

  - `"thinking-display-titles-2026-12-01"`

  - `"user-profiles-billing-2026-10-01"`

- `"anthropic-workspace-id": optional string`

  Optional header to select the Workspace for this request. The value is a Workspace ID (for example, `wrkspc_011CZkZaBF1tNoB5wlCeusgy`).

  Only needed for credentials that can act on more than one Workspace. A credential that belongs to a specific Workspace may omit it; if sent, it must match that Workspace.
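
A script that works with both kinds of credentials might send `anthropic-workspace-id` only when a Workspace ID is available. This is a minimal sketch: `request_headers` and the `WORKSPACE_ID` variable are hypothetical names, and the `curl` usage assumes version 7.55.0 or later, which can read headers from standard input with `-H @-`.

```bash
# Hypothetical helper: prints one header per line.
# $1 is an optional Workspace ID; the workspace header is omitted when it is empty.
request_headers() {
  echo 'anthropic-version: 2026-10-21'
  echo 'anthropic-beta: managed-agents-2026-04-01'
  if [ -n "${1:-}" ]; then
    echo "anthropic-workspace-id: $1"
  fi
}

# Usage (WORKSPACE_ID is a hypothetical variable; assumes curl 7.55.0 or later):
#   request_headers "${WORKSPACE_ID:-}" |
#     curl "https://api.anthropic.com/v1/deployments/$DEPLOYMENT_ID/run" \
#       -X POST -H @- -H 'Content-Length: 0' \
#       -H "Authorization: Bearer $ANTHROPIC_API_KEY"
request_headers wrkspc_011CZkZaBF1tNoB5wlCeusgy
```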

### Returns

- `BetaManagedAgentsDeploymentRun object`

  A persistent, append-only record of a single deployment execution. It records whether session creation succeeded or failed; it does not track the session's lifecycle.

  - `type: "deployment_run"`

  - `id: string`

    Unique identifier for this run (`drun_...`).

  - `agent: BetaManagedAgentsAgentReference`

    Snapshot of the agent at fire time. Always fully resolved, because deployments pin both the agent and its version.

    - `type: "agent"`

    - `id: string`

    - `version: number`

      format: int32

  - `created_at: string`

    Time this run record was persisted.

    format: date-time

  - `deployment_id: string`

    ID of the deployment that produced this run.

  - `error: BetaManagedAgentsEnvironmentArchivedRunErrorObject or BetaManagedAgentsAgentArchivedRunErrorObject or BetaManagedAgentsEnvironmentNotFoundRunErrorObject or 13 more or null`

    Populated on creation failure. Null on success. Exactly one of `session_id` or `error` is non-null.

    - `BetaManagedAgentsEnvironmentArchivedRunErrorObject object`

      The deployment's environment was archived.

      - `type: "environment_archived_error"`

      - `message: string`

        Human-readable error description.

    - `BetaManagedAgentsAgentArchivedRunErrorObject object`

      The deployment's agent was archived.

      - `type: "agent_archived_error"`

      - `message: string`

        Human-readable error description.

    - `BetaManagedAgentsEnvironmentNotFoundRunErrorObject object`

      The deployment's environment no longer exists.

      - `type: "environment_not_found_error"`

      - `message: string`

        Human-readable error description.

    - `BetaManagedAgentsVaultNotFoundRunErrorObject object`

      A vault referenced by the deployment no longer exists.

      - `type: "vault_not_found_error"`

      - `message: string`

        Human-readable error description.

    - `BetaManagedAgentsVaultArchivedRunErrorObject object`

      A vault referenced by the deployment is archived.

      - `type: "vault_archived_error"`

      - `message: string`

        Human-readable error description.

    - `BetaManagedAgentsFileNotFoundRunErrorObject object`

      A file resource referenced by the deployment no longer exists.

      - `type: "file_not_found_error"`

      - `message: string`

        Human-readable error description.

    - `BetaManagedAgentsMemoryStoreArchivedRunErrorObject object`

      A memory store referenced by the deployment is archived.

      - `type: "memory_store_archived_error"`

      - `message: string`

        Human-readable error description.

    - `BetaManagedAgentsSkillNotFoundRunErrorObject object`

      A skill referenced by the deployment's agent no longer exists.

      - `type: "skill_not_found_error"`

      - `message: string`

        Human-readable error description.

    - `BetaManagedAgentsSessionResourceNotFoundRunErrorObject object`

      A referenced resource no longer exists and its kind was not reported.

      - `type: "session_resource_not_found_error"`

      - `message: string`

        Human-readable error description.

    - `BetaManagedAgentsWorkspaceArchivedRunErrorObject object`

      The deployment's workspace was archived.

      - `type: "workspace_archived_error"`

      - `message: string`

        Human-readable error description.

    - `BetaManagedAgentsOrganizationDisabledRunErrorObject object`

      The deployment's organization is disabled.

      - `type: "organization_disabled_error"`

      - `message: string`

        Human-readable error description.

    - `BetaManagedAgentsSessionRateLimitedRunErrorObject object`

      Session creation was rejected due to rate limiting. The schedule keeps firing; subsequent runs may succeed.

      - `type: "session_rate_limited_error"`

      - `message: string`

        Human-readable error description.

    - `BetaManagedAgentsSessionCreationRejectedRunErrorObject object`

      The session create request was rejected with a non-retryable validation error.

      - `type: "session_creation_rejected_error"`

      - `message: string`

        Human-readable error description.

    - `BetaManagedAgentsUnknownRunErrorObject object`

      An unknown or unexpected error caused the run to fail. This is a fallback variant; clients that do not recognize a new error type can match on `message` alone.

      - `type: "unknown_error"`

      - `message: string`

        Human-readable error description.

    - `BetaManagedAgentsSelfHostedResourcesUnsupportedRunErrorObject object`

      The deployment configures resources, but its environment is self-hosted and cannot mount them.

      - `type: "self_hosted_resources_unsupported_error"`

      - `message: string`

        Human-readable error description.

    - `BetaManagedAgentsMCPEgressBlockedRunErrorObject object`

      An MCP server host used by the deployment's agent is blocked by the environment's network policy.

      - `type: "mcp_egress_blocked_error"`

      - `message: string`

        Human-readable error description.

  - `session_id: string or null`

    ID of the created session. Populated on success; null on creation failure. Exactly one of `session_id` or `error` is non-null.

  - `trigger_context: BetaManagedAgentsTriggerContext`

    What triggered this run, along with any trigger-specific metadata.

    - `BetaManagedAgentsScheduleTriggerContext object`

      The run was fired by the deployment's cron schedule.

      - `type: "schedule"`

      - `scheduled_at: string`

        The UTC instant at which the cron expression matched in the configured timezone, before jitter is applied. At most one run is recorded per (`deployment_id`, `scheduled_at`) pair.

        format: date-time

    - `BetaManagedAgentsManualTriggerContext object`

      The run was started manually by creating a session directly against the deployment.

      - `type: "manual"`
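
Since exactly one of `session_id` or `error` is non-null, a client can branch on `session_id` first and then on `error.type`. The sketch below is one possible policy, not a prescribed one: `run_outcome`, its output labels, and the `run.json` file name are assumptions, and only the two error types whose retry behavior is described above get dedicated handling.

```bash
# Hypothetical helper: $1 is `session_id`, $2 is `error.type`.
# A JSON null is expected as the literal text "null" (as `jq -r` prints it).
run_outcome() {
  if [ "$1" != "null" ]; then
    echo "started $1"
    return 0
  fi
  case "$2" in
    # Rate limited: subsequent runs may succeed.
    session_rate_limited_error) echo 'retry-later' ;;
    # Non-retryable validation error: repeating the same request will not help.
    session_creation_rejected_error) echo 'do-not-retry' ;;
    # Assumption: leave every other (or unrecognized) type for manual review.
    *) echo 'inspect-message' ;;
  esac
}

# With jq and a saved response (run.json is a hypothetical file name):
#   run_outcome "$(jq -r .session_id run.json)" "$(jq -r .error.type run.json)"
run_outcome null session_rate_limited_error  # prints retry-later
```

The catch-all branch also keeps the script working if new error types are added later.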

### Example

```bash
curl https://api.anthropic.com/v1/deployments/$DEPLOYMENT_ID/run \
    -X POST \
    -H 'Content-Length: 0' \
    -H 'anthropic-version: 2026-10-21' \
    -H 'anthropic-beta: managed-agents-2026-04-01' \
    -H "Authorization: Bearer $ANTHROPIC_API_KEY"
```

#### Response (200)

```json
{
  "id": "id",
  "agent": {
    "id": "agent_011CZkYqphY8vELVzwCUpqiQ",
    "type": "agent",
    "version": 1
  },
  "created_at": "2019-12-27T18:11:19.117Z",
  "deployment_id": "deployment_id",
  "error": {
    "message": "message",
    "type": "environment_archived_error"
  },
  "session_id": "session_id",
  "trigger_context": {
    "scheduled_at": "2019-12-27T18:11:19.117Z",
    "type": "schedule"
  },
  "type": "deployment_run"
}
```

### Example (Claude Platform on AWS)

```bash
curl https://aws-external-anthropic.$AWS_REGION.api.aws/v1/deployments/$DEPLOYMENT_ID/run \
    -X POST \
    -H 'anthropic-version: 2026-10-21' \
    -H 'anthropic-beta: managed-agents-2026-04-01' \
    --aws-sigv4 "aws:amz:$AWS_REGION:aws-external-anthropic" \
    --user "$AWS_ACCESS_KEY_ID:$AWS_SECRET_ACCESS_KEY" \
    -H "x-amz-security-token: $AWS_SESSION_TOKEN" \
    -H "anthropic-workspace-id: $ANTHROPIC_AWS_WORKSPACE_ID"
```

### Example (Google Cloud, Anthropic managed)

```bash
curl https://claude.googleapis.com/v1/projects/$ANTHROPIC_GOOGLE_CLOUD_PROJECT/locations/global/workspaces/$ANTHROPIC_GOOGLE_CLOUD_WORKSPACE_ID/invoke/v1/deployments/$DEPLOYMENT_ID/run \
    -X POST \
    -H 'Content-Length: 0' \
    -H 'anthropic-version: 2026-10-21' \
    -H 'anthropic-beta: managed-agents-2026-04-01' \
    -H "Authorization: Bearer $(gcloud auth application-default print-access-token)"
```

## Pause Deployment

**POST** `/v1/deployments/{deployment_id}/pause`

Pause the deployment. Autonomous triggers are suppressed while it is paused; manual runs are still permitted.

### Path parameters

- `deployment_id: string`

  Unique identifier of the deployment to pause.

### Headers

- `"anthropic-version": optional string`

  The version of the Claude API you want to use.

  Read more about versioning and our version history [here](https://platform.claude.com/docs/en/api/versioning?sdk=http).

- `"anthropic-beta": optional array of AnthropicBeta`

  This endpoint is in beta: requests must send `managed-agents-2026-04-01` in this header.

  - `string`

  - `"computer-use-2024-10-22"`

  - `"computer-use-2025-01-24"`

  - `"output-128k-2025-02-19"`

  - `"mcp-client-2025-04-04"`

  - `"mcp-client-2025-11-20"`

  - `"dev-full-thinking-2025-05-14"`

  - `"interleaved-thinking-2025-05-14"`

  - `"code-execution-2025-05-22"`

  - `"context-1m-2025-08-07"`

  - `"context-management-2025-06-27"`

  - `"model-context-window-exceeded-2025-08-26"`

  - `"fast-mode-2026-02-01"`

  - `"output-300k-2026-03-24"`

  - `"user-profiles-2026-03-24"`

  - `"user-profiles-2026-08-18"`

  - `"user-profiles-2026-09-04"`

  - `"advisor-tool-2026-03-01"`

  - `"managed-agents-2026-04-01"`

  - `"dreaming-2026-04-21"`

  - `"thinking-token-count-2026-05-13"`

  - `"server-side-fallback-2026-06-01"`

  - `"server-side-fallback-2026-07-01"`

  - `"fallback-credit-2026-06-01"`

  - `"fallback-credit-2026-07-01"`

  - `"agent-memory-2026-07-22"`

  - `"mid-conversation-tool-changes-2026-07-01"`

  - `"compact-2026-01-12"`

  - `"computer-use-2025-11-24"`

  - `"mcp-tunnels-2026-06-22"`

  - `"structured-outputs-2025-11-13"`

  - `"task-budgets-2026-03-13"`

  - `"thinking-display-updates-2026-08-18"`

  - `"mid-conversation-output-config-2026-07-01"`

  - `"thinking-binding-controls-2026-08-01"`

  - `"mid-conversation-system-clear-at-2026-08-21"`

  - `"compact-2026-09-04"`

  - `"inline-tools-2026-09-15"`

  - `"mcp-client-2026-09-15"`

  - `"ce-plugins-2026-09-01"`

  - `"spend-limit-reads-2026-09-26"`

  - `"telemetry-destinations-2026-08-11"`

  - `"webhooks-2026-10-07"`

  - `"admin-user-sign-out-2026-10-08"`

  - `"message-threads-2026-08-12"`

  - `"analytics-usage-cost-2026-08-24"`

  - `"experimental-claude-tag-2026-10-21"`

  - `"admin-ip-allowlist-2026-10-22"`

  - `"ce-claude-code-managed-settings-2026-10-06"`

  - `"ce-connectors-2026-09-16"`

  - `"ce-project-tags-2026-10-09"`

  - `"efs-2026-10-01"`

  - `"google-managed-data-controls-2026-09-01"`

  - `"mcp-client-2026-11-21"`

  - `"platform-efs-attestation-2026-11-05"`

  - `"resumption-2026-10-08"`

  - `"thinking-display-titles-2026-12-01"`

  - `"user-profiles-billing-2026-10-01"`

- `"anthropic-workspace-id": optional string`

  Optional header to select the Workspace for this request. The value is a Workspace ID (for example, `wrkspc_011CZkZaBF1tNoB5wlCeusgy`).

  Only needed for credentials that can act on more than one Workspace. A credential that belongs to a specific Workspace may omit it; if sent, it must match that Workspace.

### Returns

- `BetaManagedAgentsDeployment object`

  A deployment is a configured instance of an agent. It binds the agent to everything needed to run it autonomously: an environment, credentials, initial events, and an optional schedule.

  - `type: "deployment"`

  - `id: string`

    Unique identifier for this deployment.

  - `agent: BetaManagedAgentsAgentReference`

    Reference to the agent this deployment runs, resolved to a concrete version.

    - `type: "agent"`

    - `id: string`

    - `version: number`

      format: int32

  - `archived_at: string or null`

    Time the deployment was archived. Null if not archived.

    format: date-time

  - `async_tools: BetaManagedAgentsSessionAsyncTools`

    Whether the agent can keep working and respond to messages while its tool calls run. Applies to each session created from this deployment.

    - `BetaManagedAgentsSessionAsyncToolsEnabled object`

      The agent can keep working while its tool calls run.

      - `type: "enabled"`

    - `BetaManagedAgentsSessionAsyncToolsDisabled object`

      The agent waits for the results of its tool calls before resuming work.

      - `type: "disabled"`

  - `created_at: string`

    Time the deployment was created.

    format: date-time

  - `description: string or null`

    Description of what the deployment does.

  - `environment_id: string`

    ID of the `environment` where sessions run.

  - `initial_events: array of BetaManagedAgentsDeploymentInitialEvent`

    Events sent to each session immediately after creation.

    - `BetaManagedAgentsDeploymentUserMessageEvent object`

      A user message sent to the session.

      - `type: "user.message"`

      - `content: array of BetaManagedAgentsTextBlock or BetaManagedAgentsImageBlock or BetaManagedAgentsDocumentBlock or BetaManagedAgentsRedactedBlock`

        Array of content blocks for the user message.

        - `BetaManagedAgentsTextBlock object`

          Regular text content.

          - `type: "text"`

          - `text: string`

            The text content.

            minLength: 1

        - `BetaManagedAgentsImageBlock object`

          Image content specified directly as base64 data, or referenced by URL or file ID.

          - `type: "image"`

          - `source: BetaManagedAgentsBase64ImageSource or BetaManagedAgentsURLImageSource or BetaManagedAgentsFileImageSource`

            The source of the image data.

            - `BetaManagedAgentsBase64ImageSource object`

              Base64-encoded image data.

              - `type: "base64"`

              - `data: string`

                Base64-encoded image data.

                minLength: 1

              - `media_type: string`

                MIME type of the image (e.g., "image/png", "image/jpeg", "image/gif", "image/webp").

                minLength: 1

            - `BetaManagedAgentsURLImageSource object`

              Image referenced by URL.

              - `type: "url"`

              - `url: string`

                URL of the image to fetch.

                minLength: 1

            - `BetaManagedAgentsFileImageSource object`

              Image referenced by file ID.

              - `type: "file"`

              - `file_id: string`

                ID of a previously uploaded file.

                minLength: 1

        - `BetaManagedAgentsDocumentBlock object`

          Document content specified directly as base64 data or plain text, or referenced by URL or file ID.

          - `type: "document"`

          - `source: BetaManagedAgentsBase64DocumentSource or BetaManagedAgentsPlainTextDocumentSource or BetaManagedAgentsURLDocumentSource or BetaManagedAgentsFileDocumentSource`

            The source of the document data.

            - `BetaManagedAgentsBase64DocumentSource object`

              Base64-encoded document data.

              - `type: "base64"`

              - `data: string`

                Base64-encoded document data.

                minLength: 1

              - `media_type: string`

                MIME type of the document (e.g., "application/pdf").

                minLength: 1

            - `BetaManagedAgentsPlainTextDocumentSource object`

              Plain text document content.

              - `type: "text"`

              - `data: string`

                The plain text content.

                minLength: 1

              - `media_type: "text/plain"`

                MIME type of the text content. Must be "text/plain".

            - `BetaManagedAgentsURLDocumentSource object`

              Document referenced by URL.

              - `type: "url"`

              - `url: string`

                URL of the document to fetch.

                minLength: 1

            - `BetaManagedAgentsFileDocumentSource object`

              Document referenced by file ID.

              - `type: "file"`

              - `file_id: string`

                ID of a previously uploaded file.

                minLength: 1

          - `context: optional string or null`

            Additional context about the document for the model.

          - `title: optional string or null`

            The title of the document.

        - `BetaManagedAgentsRedactedBlock object`

          Placeholder for content withheld by Anthropic model policy.

          - `type: "redacted"`

    - `BetaManagedAgentsDeploymentUserDefineOutcomeEvent object`

      An outcome the agent should work toward. The agent begins work on receipt.

      - `type: "user.define_outcome"`

      - `description: string`

        What the agent should produce. This is the task specification.

      - `rubric: BetaManagedAgentsFileRubric or BetaManagedAgentsTextRubric`

        How to grade the outcome, given as inline text or a file reference.

        - `BetaManagedAgentsFileRubric object`

          Rubric referenced by a file uploaded via the Files API.

          - `type: "file"`

          - `file_id: string`

            ID of the rubric file.

        - `BetaManagedAgentsTextRubric object`

          Rubric content provided inline as text.

          - `type: "text"`

          - `content: string`

            Rubric content, in plain text or Markdown. The grader treats it as freeform text.

      - `max_iterations: optional number or null`

        Number of evaluate-then-revise cycles to attempt before giving up. Defaults to 3; maximum 20.

        format: int32

    - `BetaManagedAgentsDeploymentSystemMessageEvent object`

      Privileged context for the accompanying turn and all subsequent turns, appended to the session's system context as a `role: "system"` turn rather than replacing the top-level system prompt.

      - `type: "system.message"`

      - `content: array of BetaManagedAgentsSystemContentBlock`

        System content blocks to append. Text-only.

        - `type: "text"`

        - `text: string`

          The text content.

          minLength: 1

  - `metadata: map[string]`

    Arbitrary key-value metadata. Maximum 16 pairs.

  - `name: string`

    Human-readable name.

  - `paused_reason: BetaManagedAgentsDeploymentPausedReason or null`

    Why the deployment is `paused`. Non-null exactly when `status` is `paused`; null otherwise.

    - `BetaManagedAgentsManualDeploymentPausedReason object`

      The caller invoked the pause endpoint on the deployment.

      - `type: "manual"`

    - `BetaManagedAgentsErrorDeploymentPausedReason object`

      A scheduled run failed with an error that automatically pauses the deployment.

      - `type: "error"`

      - `error: BetaManagedAgentsDeploymentPausedReasonErrorObject`

        The failed run's error.

        - `BetaManagedAgentsEnvironmentArchivedDeploymentPausedReasonErrorObject object`

          The deployment's environment was archived.

          - `type: "environment_archived_error"`

        - `BetaManagedAgentsAgentArchivedDeploymentPausedReasonErrorObject object`

          The deployment's agent was archived.

          - `type: "agent_archived_error"`

        - `BetaManagedAgentsEnvironmentNotFoundDeploymentPausedReasonErrorObject object`

          The deployment's environment no longer exists.

          - `type: "environment_not_found_error"`

        - `BetaManagedAgentsVaultNotFoundDeploymentPausedReasonErrorObject object`

          A vault referenced by the deployment no longer exists.

          - `type: "vault_not_found_error"`

        - `BetaManagedAgentsFileNotFoundDeploymentPausedReasonErrorObject object`

          A file resource referenced by the deployment no longer exists.

          - `type: "file_not_found_error"`

        - `BetaManagedAgentsSessionResourceNotFoundDeploymentPausedReasonErrorObject object`

          A referenced resource no longer exists and its kind was not reported.

          - `type: "session_resource_not_found_error"`

        - `BetaManagedAgentsWorkspaceArchivedDeploymentPausedReasonErrorObject object`

          The deployment's workspace was archived.

          - `type: "workspace_archived_error"`

        - `BetaManagedAgentsOrganizationDisabledDeploymentPausedReasonErrorObject object`

          The deployment's organization is disabled.

          - `type: "organization_disabled_error"`

        - `BetaManagedAgentsMemoryStoreArchivedDeploymentPausedReasonErrorObject object`

          A memory store referenced by the deployment is archived.

          - `type: "memory_store_archived_error"`

        - `BetaManagedAgentsSkillNotFoundDeploymentPausedReasonErrorObject object`

          A skill referenced by the deployment's agent no longer exists.

          - `type: "skill_not_found_error"`

        - `BetaManagedAgentsVaultArchivedDeploymentPausedReasonErrorObject object`

          A vault referenced by the deployment is archived.

          - `type: "vault_archived_error"`

        - `BetaManagedAgentsUnknownDeploymentPausedReasonErrorObject object`

          An unrecognized error auto-paused the deployment. A fallback variant; matches a run whose `error.type` is `unknown_error`.

          - `type: "unknown_error"`

        - `BetaManagedAgentsSelfHostedResourcesUnsupportedDeploymentPausedReasonErrorObject object`

          The deployment configures resources, but its environment is self-hosted and cannot mount them.

          - `type: "self_hosted_resources_unsupported_error"`

        - `BetaManagedAgentsMCPEgressBlockedDeploymentPausedReasonErrorObject object`

          An MCP server host used by the deployment's agent is blocked by the environment's network policy.

          - `type: "mcp_egress_blocked_error"`

  - `resources: array of BetaManagedAgentsSessionResourceConfig`

    Resources attached to sessions created from this deployment. Echoes the input minus write-only credentials.

    - `BetaManagedAgentsGitHubRepositoryResourceConfig object`

      A GitHub repository mounted into each session's container. The authorization token is write-only and never returned.

      - `type: "github_repository"`

      - `url: string`

        GitHub URL of the repository.

      - `checkout: optional BetaManagedAgentsBranchCheckout or BetaManagedAgentsCommitCheckout or null`

        Branch or commit to check out. Defaults to the repository's default branch.

        - `BetaManagedAgentsBranchCheckout object`

          - `type: "branch"`

          - `name: string`

            Branch name to check out.

            minLength: 1, maxLength: 255

        - `BetaManagedAgentsCommitCheckout object`

          - `type: "commit"`

          - `sha: string`

            Full commit SHA to check out.

            minLength: 7, maxLength: 64, pattern: ^[0-9a-fA-F]+$

      - `mount_path: optional string or null`

        Mount path in the container. Defaults to `/workspace/<repo-name>`.

    - `BetaManagedAgentsFileResourceConfig object`

      A file mounted into each session's container.

      - `type: "file"`

      - `file_id: string`

        ID of a previously uploaded file.

      - `mount_path: optional string or null`

        Mount path in the container. Defaults to `/mnt/session/uploads/<file_id>`.

    - `BetaManagedAgentsMemoryStoreResourceConfig object`

      A memory store attached to each session created from this deployment.

      - `type: "memory_store"`

      - `memory_store_id: string`

        The memory store ID (`memstore_...`). Must belong to the caller's organization and workspace.

      - `access: optional "read_write" or "read_only" or null`

        Access mode for the mounted store. Defaults to `read_write`. `read_only` mounts the store as a read-only filesystem.

        - `"read_write"`

        - `"read_only"`

      - `instructions: optional string or null`

        Per-attachment guidance for the agent on how to use this store. Rendered into the memory section of the system prompt. Maximum 4096 characters.

  - `schedule: BetaManagedAgentsSchedule or null`

    Recurring cron schedule. Presence enables scheduled execution; null means manual-only. Includes computed timestamps (next fire times, last run) on the cron variant.

    - `type: "cron"`

    - `expression: string`

      5-field POSIX cron expression: minute, hour, day-of-month, month, day-of-week (e.g., `0 9 * * 1-5` for weekdays at 9am). Day-of-week is 0-7, where 0 and 7 both mean Sunday. Extended cron syntax (seconds or year fields, and the special characters `L`, `W`, `#`, and `?`) is not supported, nor are predefined shortcuts such as `@daily`.

      minLength: 1, maxLength: 256

    - `timezone: string`

      IANA timezone identifier (e.g., "America/Los_Angeles", "UTC").

      minLength: 1

    - `last_run_at: optional string or null`

      Time the most recent scheduled run actually started. Null until one completes; preserved after the deployment is archived. Manual runs do not update this.

      format: date-time

    - `upcoming_runs_at: optional array of string`

      Up to 5 timestamps of upcoming cron occurrences. Non-empty for active and paused deployments (reflects what the schedule would do if unpaused); empty once the deployment is archived (`archived_at` set). Each fire is offset by a small per-schedule jitter, so a run will actually start at or shortly after its listed time.

  - `status: BetaManagedAgentsDeploymentStatus`

    Computed status of the deployment: `active` or `paused`. Archived deployments report `active` with `archived_at` set.

    - `"active"`

      The deployment is active and can run sessions. Archived deployments also report this status; check `archived_at` to distinguish them.

    - `"paused"`

      The deployment is paused. Autonomous triggers are suppressed; manual runs are still permitted.

  - `updated_at: string`

    Time the deployment was last updated.

    format: date-time

  - `vault_ids: array of string`

    Vault IDs supplying stored credentials for sessions created from this deployment.

  - `budget: optional BetaManagedAgentsBudgetLimit or null`

    Spend ceiling applied to each session created from this deployment. Absent when no budget is set.

    - `type: "limit"`

    - `max_list_cost: BetaMonetaryAmount`

      Maximum list cost the session may accrue. List price is used regardless of any negotiated discount, so the cap triggers at or before the point where the actual charge reaches it.

      - `amount: string`

        Amount in minor units of the currency, as an integer decimal string with no leading zeros: "2500" is $25.00 and "50" is fifty cents. The value is a string rather than a number so that no floating-point rounding is ever applied.

        maxLength: 19, pattern: ^(0|[1-9]\d*)$

      - `currency: BetaCurrency`

        Uppercase ISO-4217 currency code. `USD` is the only currency currently supported; the accepted set is closed and grows only when a new currency is priced.
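
The `max_list_cost.amount` encoding can be handled without any numeric conversion. The following is a minimal sketch, assuming `USD` with two minor-unit digits; `format_usd_amount` is a hypothetical helper, not part of the API.

```bash
# Hypothetical helper: render a USD `amount` (minor units) as dollars.
# Assumption: the currency is USD, so the last two digits are cents.
format_usd_amount() {
  local amount="$1"
  # Mirror the documented constraints: maxLength 19, pattern ^(0|[1-9]\d*)$.
  if (( ${#amount} > 19 )) || [[ ! "$amount" =~ ^(0|[1-9][0-9]*)$ ]]; then
    echo "invalid amount: $amount" >&2
    return 1
  fi
  # Left-pad to three digits so there is always a dollar part.
  while (( ${#amount} < 3 )); do amount="0$amount"; done
  # Split the string: all but the last two digits, then the last two.
  printf '$%s.%s\n' "${amount:0:${#amount}-2}" "${amount: -2}"
}

format_usd_amount 2500  # prints $25.00
format_usd_amount 50    # prints $0.50
```

Slicing the string also avoids overflow, since some 19-digit values do not fit in a signed 64-bit integer.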

### Example

```bash
curl https://api.anthropic.com/v1/deployments/$DEPLOYMENT_ID/pause \
    -X POST \
    -H 'Content-Length: 0' \
    -H 'anthropic-version: 2026-10-21' \
    -H 'anthropic-beta: managed-agents-2026-04-01' \
    -H "Authorization: Bearer $ANTHROPIC_API_KEY"
```

#### Response (200)

```json
{
  "id": "depl_011CZkZcDH3vPqd7xnEfwTai",
  "agent": {
    "id": "agent_011CZkYpogX7uDKUyvBTophP",
    "type": "agent",
    "version": 1
  },
  "archived_at": null,
  "async_tools": {
    "type": "disabled"
  },
  "created_at": "2026-03-15T10:00:00Z",
  "description": "Compiles yesterday's orders into a report every weekday morning.",
  "environment_id": "env_011CZkZ9X2dpNyB7HsEFoRfW",
  "initial_events": [
    {
      "content": [
        {
          "text": "Compile yesterday's orders into report.md.",
          "type": "text"
        }
      ],
      "type": "user.message"
    }
  ],
  "metadata": {},
  "name": "Daily order report",
  "paused_reason": null,
  "resources": [],
  "schedule": {
    "expression": "0 9 * * 1-5",
    "timezone": "America/Los_Angeles",
    "type": "cron",
    "last_run_at": "2026-03-16T16:00:09Z",
    "upcoming_runs_at": [
      "2026-03-17T16:00:00Z",
      "2026-03-18T16:00:00Z"
    ]
  },
  "status": "active",
  "type": "deployment",
  "updated_at": "2026-03-15T10:00:00Z",
  "vault_ids": [
    "vlt_011CZkZDLs7fYzm1hXNPeRjv"
  ],
  "budget": {
    "max_list_cost": {
      "amount": "2500",
      "currency": "USD"
    },
    "type": "limit"
  }
}
```
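
Because archived deployments also report `active`, `status` alone does not describe a deployment's state. One possible way to combine `status`, `archived_at`, and `paused_reason` is sketched here; `describe_deployment` and its output strings are hypothetical, and JSON nulls are assumed to arrive as the literal text `null`.

```bash
# Hypothetical helper: summarize a deployment's state from four response fields.
# Arguments: status, archived_at, paused_reason.type, paused_reason.error.type
# Assumption: a JSON null is passed as the literal string "null".
describe_deployment() {
  local status="$1" archived_at="$2" reason_type="$3" error_type="$4"
  if [[ "$archived_at" != "null" ]]; then
    # Check this first: archived deployments still report status "active".
    echo "archived"
  elif [[ "$status" == "active" ]]; then
    echo "active"
  elif [[ "$reason_type" == "manual" ]]; then
    # The caller invoked the pause endpoint.
    echo "paused manually"
  else
    # A failed scheduled run auto-paused the deployment.
    echo "auto-paused by $error_type"
  fi
}

describe_deployment paused null manual null                # prints paused manually
describe_deployment paused null error vault_archived_error # prints auto-paused by vault_archived_error
```

If `jq` is available, `jq -r '.status, .archived_at, .paused_reason.type, .paused_reason.error.type'` prints the four values in this order, with `null` for any that are unset.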

### Example (Claude Platform on AWS)

```bash
curl https://aws-external-anthropic.$AWS_REGION.api.aws/v1/deployments/$DEPLOYMENT_ID/pause \
    -X POST \
    -H 'anthropic-version: 2026-10-21' \
    -H 'anthropic-beta: managed-agents-2026-04-01' \
    --aws-sigv4 "aws:amz:$AWS_REGION:aws-external-anthropic" \
    --user "$AWS_ACCESS_KEY_ID:$AWS_SECRET_ACCESS_KEY" \
    -H "x-amz-security-token: $AWS_SESSION_TOKEN" \
    -H "anthropic-workspace-id: $ANTHROPIC_AWS_WORKSPACE_ID"
```

### Example (Google Cloud, Anthropic managed)

```bash
curl https://claude.googleapis.com/v1/projects/$ANTHROPIC_GOOGLE_CLOUD_PROJECT/locations/global/workspaces/$ANTHROPIC_GOOGLE_CLOUD_WORKSPACE_ID/invoke/v1/deployments/$DEPLOYMENT_ID/pause \
    -X POST \
    -H 'Content-Length: 0' \
    -H 'anthropic-version: 2026-10-21' \
    -H 'anthropic-beta: managed-agents-2026-04-01' \
    -H "Authorization: Bearer $(gcloud auth application-default print-access-token)"
```

## Unpause Deployment

**POST** `/v1/deployments/{deployment_id}/unpause`

Unpause Deployment

### Path parameters

- `deployment_id: string`

  Unique identifier of the deployment to unpause.

### Headers

- `"anthropic-version": optional string`

  The version of the Claude API you want to use.

  Read more about versioning and our version history [here](https://platform.claude.com/docs/en/api/versioning?sdk=http).

- `"anthropic-beta": optional array of AnthropicBeta`

  This endpoint is in beta: requests must send `managed-agents-2026-04-01` in this header.

  - `string`

  - `"computer-use-2024-10-22"`

  - `"computer-use-2025-01-24"`

  - `"output-128k-2025-02-19"`

  - `"mcp-client-2025-04-04"`

  - `"mcp-client-2025-11-20"`

  - `"dev-full-thinking-2025-05-14"`

  - `"interleaved-thinking-2025-05-14"`

  - `"code-execution-2025-05-22"`

  - `"context-1m-2025-08-07"`

  - `"context-management-2025-06-27"`

  - `"model-context-window-exceeded-2025-08-26"`

  - `"fast-mode-2026-02-01"`

  - `"output-300k-2026-03-24"`

  - `"user-profiles-2026-03-24"`

  - `"user-profiles-2026-08-18"`

  - `"user-profiles-2026-09-04"`

  - `"advisor-tool-2026-03-01"`

  - `"managed-agents-2026-04-01"`

  - `"dreaming-2026-04-21"`

  - `"thinking-token-count-2026-05-13"`

  - `"server-side-fallback-2026-06-01"`

  - `"server-side-fallback-2026-07-01"`

  - `"fallback-credit-2026-06-01"`

  - `"fallback-credit-2026-07-01"`

  - `"agent-memory-2026-07-22"`

  - `"mid-conversation-tool-changes-2026-07-01"`

  - `"compact-2026-01-12"`

  - `"computer-use-2025-11-24"`

  - `"mcp-tunnels-2026-06-22"`

  - `"structured-outputs-2025-11-13"`

  - `"task-budgets-2026-03-13"`

  - `"thinking-display-updates-2026-08-18"`

  - `"mid-conversation-output-config-2026-07-01"`

  - `"thinking-binding-controls-2026-08-01"`

  - `"mid-conversation-system-clear-at-2026-08-21"`

  - `"compact-2026-09-04"`

  - `"inline-tools-2026-09-15"`

  - `"mcp-client-2026-09-15"`

  - `"ce-plugins-2026-09-01"`

  - `"spend-limit-reads-2026-09-26"`

  - `"telemetry-destinations-2026-08-11"`

  - `"webhooks-2026-10-07"`

  - `"admin-user-sign-out-2026-10-08"`

  - `"message-threads-2026-08-12"`

  - `"analytics-usage-cost-2026-08-24"`

  - `"experimental-claude-tag-2026-10-21"`

  - `"admin-ip-allowlist-2026-10-22"`

  - `"ce-claude-code-managed-settings-2026-10-06"`

  - `"ce-connectors-2026-09-16"`

  - `"ce-project-tags-2026-10-09"`

  - `"efs-2026-10-01"`

  - `"google-managed-data-controls-2026-09-01"`

  - `"mcp-client-2026-11-21"`

  - `"platform-efs-attestation-2026-11-05"`

  - `"resumption-2026-10-08"`

  - `"thinking-display-titles-2026-12-01"`

  - `"user-profiles-billing-2026-10-01"`

- `"anthropic-workspace-id": optional string`

  Optional header to select the Workspace for this request. The value is a Workspace ID (for example, `wrkspc_011CZkZaBF1tNoB5wlCeusgy`).

  Only needed for credentials that can act on more than one Workspace. A credential that belongs to a specific Workspace may omit it; if sent, it must match that Workspace.
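
These headers can be assembled once and reused, adding the Workspace header only when the credential needs it. This is a minimal sketch; `build_headers`, `unpause_deployment`, `HEADERS`, and `WORKSPACE_ID` are hypothetical names chosen for illustration.

```bash
# Hypothetical helper: fill the HEADERS array with curl arguments.
# The optional first argument is a Workspace ID.
build_headers() {
  HEADERS=(
    -H 'anthropic-version: 2026-10-21'
    -H 'anthropic-beta: managed-agents-2026-04-01'
  )
  # Send the Workspace header only when an ID was supplied.
  if [[ -n "${1:-}" ]]; then
    HEADERS+=(-H "anthropic-workspace-id: $1")
  fi
}

# Hypothetical wrapper: POST to the unpause endpoint for the given deployment ID.
# Assumption: WORKSPACE_ID is unset for credentials tied to one Workspace.
unpause_deployment() {
  build_headers "${WORKSPACE_ID:-}"
  curl "https://api.anthropic.com/v1/deployments/$1/unpause" \
      -X POST \
      -H 'Content-Length: 0' \
      "${HEADERS[@]}" \
      -H "Authorization: Bearer $ANTHROPIC_API_KEY"
}

# Inspect the arguments without making a request.
build_headers wrkspc_011CZkZaBF1tNoB5wlCeusgy
printf '%s\n' "${HEADERS[@]}"
```

An array keeps each header as a single argument even though the values contain spaces.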

### Returns

- `BetaManagedAgentsDeployment object`

  A deployment is a configured instance of an agent. It binds the agent to everything needed to run it autonomously: an environment, credentials, initial events, and an optional schedule.

  - `type: "deployment"`

  - `id: string`

    Unique identifier for this deployment.

  - `agent: BetaManagedAgentsAgentReference`

    Reference to the agent this deployment runs, resolved to a concrete version.

    - `type: "agent"`

    - `id: string`

    - `version: number`

      format: int32

  - `archived_at: string or null`

    Time the deployment was archived. Null if not archived.

    format: date-time

  - `async_tools: BetaManagedAgentsSessionAsyncTools`

    Whether the agent can keep working and respond to messages while its tool calls run. Applies to each session created from this deployment.

    - `BetaManagedAgentsSessionAsyncToolsEnabled object`

      The agent can keep working while its tool calls run.

      - `type: "enabled"`

    - `BetaManagedAgentsSessionAsyncToolsDisabled object`

      The agent waits for the results of its tool calls before resuming work.

      - `type: "disabled"`

  - `created_at: string`

    Time the deployment was created.

    format: date-time

  - `description: string or null`

    Description of what the deployment does.

  - `environment_id: string`

    ID of the `environment` where sessions run.

  - `initial_events: array of BetaManagedAgentsDeploymentInitialEvent`

    Events sent to each session immediately after creation.

    - `BetaManagedAgentsDeploymentUserMessageEvent object`

      A user message sent to the session.

      - `type: "user.message"`

      - `content: array of BetaManagedAgentsTextBlock or BetaManagedAgentsImageBlock or BetaManagedAgentsDocumentBlock or BetaManagedAgentsRedactedBlock`

        Array of content blocks for the user message.

        - `BetaManagedAgentsTextBlock object`

          Regular text content.

          - `type: "text"`

          - `text: string`

            The text content.

            minLength: 1

        - `BetaManagedAgentsImageBlock object`

          Image content, specified directly as base64 data or referenced by URL or file ID.

          - `type: "image"`

          - `source: BetaManagedAgentsBase64ImageSource or BetaManagedAgentsURLImageSource or BetaManagedAgentsFileImageSource`

            The source of the image data.

            - `BetaManagedAgentsBase64ImageSource object`

              Base64-encoded image data.

              - `type: "base64"`

              - `data: string`

                Base64-encoded image data.

                minLength: 1

              - `media_type: string`

                MIME type of the image (e.g., "image/png", "image/jpeg", "image/gif", "image/webp").

                minLength: 1

            - `BetaManagedAgentsURLImageSource object`

              Image referenced by URL.

              - `type: "url"`

              - `url: string`

                URL of the image to fetch.

                minLength: 1

            - `BetaManagedAgentsFileImageSource object`

              Image referenced by file ID.

              - `type: "file"`

              - `file_id: string`

                ID of a previously uploaded file.

                minLength: 1

        - `BetaManagedAgentsDocumentBlock object`

          Document content, specified directly as base64 data or plain text, or referenced by URL or file ID.

          - `type: "document"`

          - `source: BetaManagedAgentsBase64DocumentSource or BetaManagedAgentsPlainTextDocumentSource or BetaManagedAgentsURLDocumentSource or BetaManagedAgentsFileDocumentSource`

            The source of the document data.

            - `BetaManagedAgentsBase64DocumentSource object`

              Base64-encoded document data.

              - `type: "base64"`

              - `data: string`

                Base64-encoded document data.

                minLength: 1

              - `media_type: string`

                MIME type of the document (e.g., "application/pdf").

                minLength: 1

            - `BetaManagedAgentsPlainTextDocumentSource object`

              Plain text document content.

              - `type: "text"`

              - `data: string`

                The plain text content.

                minLength: 1

              - `media_type: "text/plain"`

                MIME type of the text content. Must be "text/plain".

            - `BetaManagedAgentsURLDocumentSource object`

              Document referenced by URL.

              - `type: "url"`

              - `url: string`

                URL of the document to fetch.

                minLength: 1

            - `BetaManagedAgentsFileDocumentSource object`

              Document referenced by file ID.

              - `type: "file"`

              - `file_id: string`

                ID of a previously uploaded file.

                minLength: 1

          - `context: optional string or null`

            Additional context about the document for the model.

          - `title: optional string or null`

            The title of the document.

        - `BetaManagedAgentsRedactedBlock object`

          Placeholder for content withheld by Anthropic model policy.

          - `type: "redacted"`

    - `BetaManagedAgentsDeploymentUserDefineOutcomeEvent object`

      An outcome the agent should work toward. The agent begins work on receipt.

      - `type: "user.define_outcome"`

      - `description: string`

        What the agent should produce. This is the task specification.

      - `rubric: BetaManagedAgentsFileRubric or BetaManagedAgentsTextRubric`

        How to grade the outcome. Text or file reference.

        - `BetaManagedAgentsFileRubric object`

          Rubric referenced by a file uploaded via the Files API.

          - `type: "file"`

          - `file_id: string`

            ID of the rubric file.

        - `BetaManagedAgentsTextRubric object`

          Rubric content provided inline as text.

          - `type: "text"`

          - `content: string`

            Rubric content, as plain text or Markdown. The grader treats it as freeform text.

      - `max_iterations: optional number or null`

        Number of evaluation-and-revision cycles to attempt before giving up. Defaults to 3; maximum 20.

        format: int32

    - `BetaManagedAgentsDeploymentSystemMessageEvent object`

      Privileged context for the accompanying turn and all subsequent turns, appended to the session's system context as a `role: "system"` turn rather than replacing the top-level system prompt.

      - `type: "system.message"`

      - `content: array of BetaManagedAgentsSystemContentBlock`

        System content blocks to append. Text-only.

        - `type: "text"`

        - `text: string`

          The text content.

          minLength: 1

  - `metadata: map[string]`

    Arbitrary key-value metadata. Maximum 16 pairs.

  - `name: string`

    Human-readable name.

  - `paused_reason: BetaManagedAgentsDeploymentPausedReason or null`

    Why the deployment is `paused`. Non-null exactly when `status` is `paused`; null otherwise.

    - `BetaManagedAgentsManualDeploymentPausedReason object`

      The caller invoked the pause endpoint on the deployment.

      - `type: "manual"`

    - `BetaManagedAgentsErrorDeploymentPausedReason object`

      A scheduled run failed with an error that auto-pauses the deployment.

      - `type: "error"`

      - `error: BetaManagedAgentsDeploymentPausedReasonErrorObject`

        The failed run's error.

        - `BetaManagedAgentsEnvironmentArchivedDeploymentPausedReasonErrorObject object`

          The deployment's environment was archived.

          - `type: "environment_archived_error"`

        - `BetaManagedAgentsAgentArchivedDeploymentPausedReasonErrorObject object`

          The deployment's agent was archived.

          - `type: "agent_archived_error"`

        - `BetaManagedAgentsEnvironmentNotFoundDeploymentPausedReasonErrorObject object`

          The deployment's environment no longer exists.

          - `type: "environment_not_found_error"`

        - `BetaManagedAgentsVaultNotFoundDeploymentPausedReasonErrorObject object`

          A vault referenced by the deployment no longer exists.

          - `type: "vault_not_found_error"`

        - `BetaManagedAgentsFileNotFoundDeploymentPausedReasonErrorObject object`

          A file resource referenced by the deployment no longer exists.

          - `type: "file_not_found_error"`

        - `BetaManagedAgentsSessionResourceNotFoundDeploymentPausedReasonErrorObject object`

          A referenced resource no longer exists and its kind was not reported.

          - `type: "session_resource_not_found_error"`

        - `BetaManagedAgentsWorkspaceArchivedDeploymentPausedReasonErrorObject object`

          The deployment's workspace was archived.

          - `type: "workspace_archived_error"`

        - `BetaManagedAgentsOrganizationDisabledDeploymentPausedReasonErrorObject object`

          The deployment's organization is disabled.

          - `type: "organization_disabled_error"`

        - `BetaManagedAgentsMemoryStoreArchivedDeploymentPausedReasonErrorObject object`

          A memory store referenced by the deployment is archived.

          - `type: "memory_store_archived_error"`

        - `BetaManagedAgentsSkillNotFoundDeploymentPausedReasonErrorObject object`

          A skill referenced by the deployment's agent no longer exists.

          - `type: "skill_not_found_error"`

        - `BetaManagedAgentsVaultArchivedDeploymentPausedReasonErrorObject object`

          A vault referenced by the deployment is archived.

          - `type: "vault_archived_error"`

        - `BetaManagedAgentsUnknownDeploymentPausedReasonErrorObject object`

          An unrecognized error auto-paused the deployment. A fallback variant; matches a run whose `error.type` is `unknown_error`.

          - `type: "unknown_error"`

        - `BetaManagedAgentsSelfHostedResourcesUnsupportedDeploymentPausedReasonErrorObject object`

          The deployment configures resources, but its environment is self-hosted and cannot mount them.

          - `type: "self_hosted_resources_unsupported_error"`

        - `BetaManagedAgentsMCPEgressBlockedDeploymentPausedReasonErrorObject object`

          An MCP server host used by the deployment's agent is blocked by the environment's network policy.

          - `type: "mcp_egress_blocked_error"`

  - `resources: array of BetaManagedAgentsSessionResourceConfig`

    Resources attached to sessions created from this deployment. Echoes the input minus write-only credentials.

    - `BetaManagedAgentsGitHubRepositoryResourceConfig object`

      A GitHub repository mounted into each session's container. The authorization token is write-only and never returned.

      - `type: "github_repository"`

      - `url: string`

        GitHub URL of the repository.

      - `checkout: optional BetaManagedAgentsBranchCheckout or BetaManagedAgentsCommitCheckout or null`

        Branch or commit to check out. Defaults to the repository's default branch.

        - `BetaManagedAgentsBranchCheckout object`

          - `type: "branch"`

          - `name: string`

            Branch name to check out.

            minLength: 1, maxLength: 255

        - `BetaManagedAgentsCommitCheckout object`

          - `type: "commit"`

          - `sha: string`

            Full commit SHA to check out.

            minLength: 7, maxLength: 64, pattern: ^[0-9a-fA-F]+$

      - `mount_path: optional string or null`

        Mount path in the container. Defaults to `/workspace/<repo-name>`.

    - `BetaManagedAgentsFileResourceConfig object`

      A file mounted into each session's container.

      - `type: "file"`

      - `file_id: string`

        ID of a previously uploaded file.

      - `mount_path: optional string or null`

        Mount path in the container. Defaults to `/mnt/session/uploads/<file_id>`.

    - `BetaManagedAgentsMemoryStoreResourceConfig object`

      A memory store attached to each session created from this deployment.

      - `type: "memory_store"`

      - `memory_store_id: string`

        The memory store ID (`memstore_...`). Must belong to the caller's organization and workspace.

      - `access: optional "read_write" or "read_only" or null`

        Access mode for the mounted store. Defaults to `read_write`. `read_only` mounts the store as a read-only filesystem.

        - `"read_write"`

        - `"read_only"`

      - `instructions: optional string or null`

        Per-attachment guidance for the agent on how to use this store. Rendered into the memory section of the system prompt. Maximum 4096 characters.

  - `schedule: BetaManagedAgentsSchedule or null`

    Recurring cron schedule. Presence enables scheduled execution; null means manual-only. Includes computed timestamps (next fire times, last run) on the cron variant.

    - `type: "cron"`

    - `expression: string`

      5-field POSIX cron expression: minute, hour, day-of-month, month, day-of-week (e.g., `0 9 * * 1-5` for weekdays at 9am). Day-of-week is 0-7, where 0 and 7 both mean Sunday. Extended cron syntax (seconds or year fields, and the special characters `L`, `W`, `#`, and `?`) is not supported, nor are predefined shortcuts such as `@daily`.

      minLength: 1, maxLength: 256

    - `timezone: string`

      IANA timezone identifier (e.g., "America/Los_Angeles", "UTC").

      minLength: 1

    - `last_run_at: optional string or null`

      Time the most recent scheduled run actually started. Null until one completes; preserved after the deployment is archived. Manual runs do not update this.

      format: date-time

    - `upcoming_runs_at: optional array of string`

      Up to 5 timestamps of upcoming cron occurrences. Non-empty for active and paused deployments (reflects what the schedule would do if unpaused); empty once the deployment is archived (`archived_at` set). Each fire is offset by a small per-schedule jitter, so a run will actually start at or shortly after its listed time.

  - `status: BetaManagedAgentsDeploymentStatus`

    Computed status of the deployment: `active` or `paused`. Archived deployments report `active` with `archived_at` set.

    - `"active"`

      The deployment is active and can run sessions. Archived deployments also report this status; check `archived_at` to distinguish them.

    - `"paused"`

      The deployment is paused. Autonomous triggers are suppressed; manual runs are still permitted.

  - `updated_at: string`

    Time the deployment was last updated.

    format: date-time

  - `vault_ids: array of string`

    Vault IDs supplying stored credentials for sessions created from this deployment.

  - `budget: optional BetaManagedAgentsBudgetLimit or null`

    Spend ceiling applied to each session created from this deployment. Absent when no budget is set.

    - `type: "limit"`

    - `max_list_cost: BetaMonetaryAmount`

      Maximum list cost the session may accrue. List price is used regardless of any negotiated discount, so the cap triggers at or before the point where the actual charge reaches it.

      - `amount: string`

        Amount in minor units of the currency, as an integer decimal string with no leading zeros: "2500" is $25.00 and "50" is fifty cents. The value is a string rather than a number so that no floating-point rounding is ever applied.

        maxLength: 19, pattern: ^(0|[1-9]\d*)$

      - `currency: BetaCurrency`

        Uppercase ISO-4217 currency code. `USD` is the only currency currently supported; the accepted set is closed and grows only when a new currency is priced.
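
The `mount_path` defaults listed under `resources` can be predicted on the client, which helps when writing prompts that refer to mounted files. The repository URL takes the plain `https://github.com/{owner}/{repo}` form (no `.git` suffix), and this sketch uses its `{repo}` part as `<repo-name>`; `resolve_mount_path`, the repository URL, and the file ID are hypothetical.

```bash
# Hypothetical helper: predict where a resource is mounted in the container.
# Arguments: resource type, repository URL or file ID, optional mount_path.
resolve_mount_path() {
  local type="$1" ref="$2" mount_path="${3:-}"
  # An explicit mount_path overrides the default.
  if [[ -n "$mount_path" ]]; then
    echo "$mount_path"
    return 0
  fi
  case "$type" in
    github_repository)
      # The URL has the form https://github.com/{owner}/{repo}.
      local repo="${ref%/}"
      repo="${repo##*/}"
      echo "/workspace/$repo"
      ;;
    file)
      echo "/mnt/session/uploads/$ref"
      ;;
    *)
      # Other resource types, such as memory_store, have no mount_path field.
      return 1
      ;;
  esac
}

# Hypothetical inputs.
resolve_mount_path github_repository https://github.com/example-org/orders  # prints /workspace/orders
resolve_mount_path file file_example123  # prints /mnt/session/uploads/file_example123
```

Setting `mount_path` explicitly removes any dependence on how the default is derived.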

### Example

```bash
curl https://api.anthropic.com/v1/deployments/$DEPLOYMENT_ID/unpause \
    -X POST \
    -H 'Content-Length: 0' \
    -H 'anthropic-version: 2026-10-21' \
    -H 'anthropic-beta: managed-agents-2026-04-01' \
    -H "Authorization: Bearer $ANTHROPIC_API_KEY"
```

#### Response (200)

```json
{
  "id": "depl_011CZkZcDH3vPqd7xnEfwTai",
  "agent": {
    "id": "agent_011CZkYpogX7uDKUyvBTophP",
    "type": "agent",
    "version": 1
  },
  "archived_at": null,
  "async_tools": {
    "type": "disabled"
  },
  "created_at": "2026-03-15T10:00:00Z",
  "description": "Compiles yesterday's orders into a report every weekday morning.",
  "environment_id": "env_011CZkZ9X2dpNyB7HsEFoRfW",
  "initial_events": [
    {
      "content": [
        {
          "text": "Compile yesterday's orders into report.md.",
          "type": "text"
        }
      ],
      "type": "user.message"
    }
  ],
  "metadata": {},
  "name": "Daily order report",
  "paused_reason": null,
  "resources": [],
  "schedule": {
    "expression": "0 9 * * 1-5",
    "timezone": "America/Los_Angeles",
    "type": "cron",
    "last_run_at": "2026-03-16T16:00:09Z",
    "upcoming_runs_at": [
      "2026-03-17T16:00:00Z",
      "2026-03-18T16:00:00Z"
    ]
  },
  "status": "active",
  "type": "deployment",
  "updated_at": "2026-03-15T10:00:00Z",
  "vault_ids": [
    "vlt_011CZkZDLs7fYzm1hXNPeRjv"
  ],
  "budget": {
    "max_list_cost": {
      "amount": "2500",
      "currency": "USD"
    },
    "type": "limit"
  }
}
```

### Example (Claude Platform on AWS)

```bash
curl https://aws-external-anthropic.$AWS_REGION.api.aws/v1/deployments/$DEPLOYMENT_ID/unpause \
    -X POST \
    -H 'anthropic-version: 2026-10-21' \
    -H 'anthropic-beta: managed-agents-2026-04-01' \
    --aws-sigv4 "aws:amz:$AWS_REGION:aws-external-anthropic" \
    --user "$AWS_ACCESS_KEY_ID:$AWS_SECRET_ACCESS_KEY" \
    -H "x-amz-security-token: $AWS_SESSION_TOKEN" \
    -H "anthropic-workspace-id: $ANTHROPIC_AWS_WORKSPACE_ID"
```

### Example (Google Cloud, Anthropic managed)

```bash
curl https://claude.googleapis.com/v1/projects/$ANTHROPIC_GOOGLE_CLOUD_PROJECT/locations/global/workspaces/$ANTHROPIC_GOOGLE_CLOUD_WORKSPACE_ID/invoke/v1/deployments/$DEPLOYMENT_ID/unpause \
    -X POST \
    -H 'Content-Length: 0' \
    -H 'anthropic-version: 2026-10-21' \
    -H 'anthropic-beta: managed-agents-2026-04-01' \
    -H "Authorization: Bearer $(gcloud auth application-default print-access-token)"
```

## Domain types

### Beta Managed Agents Agent Archived Deployment Paused Reason Error Object

- `BetaManagedAgentsAgentArchivedDeploymentPausedReasonErrorObject object`

  The deployment's agent was archived.

  - `type: "agent_archived_error"`

### Beta Managed Agents Cron Schedule

- `BetaManagedAgentsCronSchedule object`

  5-field POSIX cron schedule with computed runtime timestamps.

  - `type: "cron"`

  - `expression: string`

    5-field POSIX cron expression: minute, hour, day-of-month, month, day-of-week (e.g., `0 9 * * 1-5` for weekdays at 9am). Day-of-week is 0-7, where 0 and 7 both mean Sunday. Extended cron syntax (seconds or year fields, and the special characters `L`, `W`, `#`, and `?`) is not supported, nor are predefined shortcuts such as `@daily`.

    minLength: 1, maxLength: 256

  - `timezone: string`

    IANA timezone identifier (e.g., "America/Los_Angeles", "UTC").

    minLength: 1

  - `last_run_at: optional string or null`

    Time the most recent scheduled run actually started. Null until one completes; preserved after the deployment is archived. Manual runs do not update this.

    format: date-time

  - `upcoming_runs_at: optional array of string`

    Up to 5 timestamps of upcoming cron occurrences. Non-empty for active and paused deployments (reflects what the schedule would do if unpaused); empty once the deployment is archived (`archived_at` set). Each fire is offset by a small per-schedule jitter, so a run will actually start at or shortly after its listed time.
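
Since a run starts at or shortly after its listed time, comparing a previously recorded `upcoming_runs_at` entry with the later `last_run_at` gives the observed start delay. This is a minimal sketch, assuming GNU `date`; `start_delay_seconds` is a hypothetical helper, and the scheduled timestamp is an assumed value for illustration.

```bash
# Hypothetical helper: seconds between the listed time and the actual start.
# Assumption: GNU date, which parses these timestamps with -d.
start_delay_seconds() {
  local scheduled started
  scheduled=$(date -u -d "$1" +%s) || return 1  # entry from upcoming_runs_at
  started=$(date -u -d "$2" +%s) || return 1    # value of last_run_at
  echo $(( started - scheduled ))
}

# Assumed scheduled time, paired with a last_run_at value.
start_delay_seconds 2026-03-16T16:00:00Z 2026-03-16T16:00:09Z  # prints 9
```

Monitoring code should allow for this offset rather than expect an exact match between the two fields.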

### Beta Managed Agents Cron Schedule Params

- `BetaManagedAgentsCronScheduleParams object`

  5-field POSIX cron schedule. Literal wall-clock matching in the configured timezone.

  - `type: "cron"`

  - `expression: string`

    5-field POSIX cron expression: minute, hour, day-of-month, month, day-of-week (e.g., `0 9 * * 1-5` for weekdays at 9am). Day-of-week is 0-7, where 0 and 7 both mean Sunday. Extended cron syntax (seconds or year fields, and the special characters `L`, `W`, `#`, and `?`) is not supported, nor are predefined shortcuts such as `@daily`.

    minLength: 1, maxLength: 256

  - `timezone: string`

    Required. IANA timezone identifier (e.g., "America/Los_Angeles", "UTC"). Validated against the IANA timezone database.

    minLength: 1
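
A rough client-side check can catch unsupported cron syntax before a request is sent. This sketch rejects the syntax listed above as unsupported; `check_cron_expression` and `cron_schedule_json` are hypothetical helpers.

```bash
# Hypothetical helper: a coarse syntax check, not a full cron parser.
check_cron_expression() {
  local expr="$1"
  # This rejects L, W, #, ?, and shortcuts such as @daily.
  local unsupported='[LW#?@]'
  local -a fields
  (( ${#expr} <= 256 )) || return 1
  [[ ! "$expr" =~ $unsupported ]] || return 1
  # read splits on whitespace without expanding "*" as a glob.
  read -r -a fields <<< "$expr"
  # Exactly five fields: no seconds or year field.
  (( ${#fields[@]} == 5 ))
}

# Hypothetical helper: print the schedule params as JSON if the check passes.
cron_schedule_json() {
  check_cron_expression "$1" || return 1
  printf '{"type":"cron","expression":"%s","timezone":"%s"}\n' "$1" "$2"
}

cron_schedule_json '0 9 * * 1-5' 'America/Los_Angeles'
```

The check does not verify value ranges or the timezone name, so the API response remains the final word on validity.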

### Beta Managed Agents Deployment

- `BetaManagedAgentsDeployment object`

  A deployment is a configured instance of an agent. It binds the agent to everything needed to run it autonomously: an environment, credentials, initial events, and an optional schedule.

  - `type: "deployment"`

  - `id: string`

    Unique identifier for this deployment.

  - `agent: BetaManagedAgentsAgentReference`

    Reference to the agent this deployment runs, resolved to a concrete version.

    - `type: "agent"`

    - `id: string`

    - `version: number`

      format: int32

  - `archived_at: string or null`

    Time the deployment was archived. Null if not archived.

    format: date-time

  - `async_tools: BetaManagedAgentsSessionAsyncTools`

    Whether the agent can keep working and respond to messages while its tool calls run. Applies to each session created from this deployment.

    - `BetaManagedAgentsSessionAsyncToolsEnabled object`

      The agent can keep working while its tool calls run.

      - `type: "enabled"`

    - `BetaManagedAgentsSessionAsyncToolsDisabled object`

      The agent waits for the results of its tool calls before resuming work.

      - `type: "disabled"`

  - `created_at: string`

    Time the deployment was created.

    format: date-time

  - `description: string or null`

    Description of what the deployment does.

  - `environment_id: string`

    ID of the `environment` where sessions run.

  - `initial_events: array of BetaManagedAgentsDeploymentInitialEvent`

    Events sent to each session immediately after creation.

    - `BetaManagedAgentsDeploymentUserMessageEvent object`

      A user message sent to the session.

      - `type: "user.message"`

      - `content: array of BetaManagedAgentsTextBlock or BetaManagedAgentsImageBlock or BetaManagedAgentsDocumentBlock or BetaManagedAgentsRedactedBlock`

        Array of content blocks for the user message.

        - `BetaManagedAgentsTextBlock object`

          Regular text content.

          - `type: "text"`

          - `text: string`

            The text content.

            minLength: 1

        - `BetaManagedAgentsImageBlock object`

          Image content, specified directly as base64 data or referenced by URL or file ID.

          - `type: "image"`

          - `source: BetaManagedAgentsBase64ImageSource or BetaManagedAgentsURLImageSource or BetaManagedAgentsFileImageSource`

            The source of the image data.

            - `BetaManagedAgentsBase64ImageSource object`

              Base64-encoded image data.

              - `type: "base64"`

              - `data: string`

                Base64-encoded image data.

                minLength: 1

              - `media_type: string`

                MIME type of the image (e.g., "image/png", "image/jpeg", "image/gif", "image/webp").

                minLength: 1

            - `BetaManagedAgentsURLImageSource object`

              Image referenced by URL.

              - `type: "url"`

              - `url: string`

                URL of the image to fetch.

                minLength: 1

            - `BetaManagedAgentsFileImageSource object`

              Image referenced by file ID.

              - `type: "file"`

              - `file_id: string`

                ID of a previously uploaded file.

                minLength: 1

        - `BetaManagedAgentsDocumentBlock object`

          Document content, specified directly as base64 data or plain text, or referenced by URL or file ID.

          - `type: "document"`

          - `source: BetaManagedAgentsBase64DocumentSource or BetaManagedAgentsPlainTextDocumentSource or BetaManagedAgentsURLDocumentSource or BetaManagedAgentsFileDocumentSource`

            The source of the document data.

            - `BetaManagedAgentsBase64DocumentSource object`

              Base64-encoded document data.

              - `type: "base64"`

              - `data: string`

                Base64-encoded document data.

                minLength: 1

              - `media_type: string`

                MIME type of the document (e.g., "application/pdf").

                minLength: 1

            - `BetaManagedAgentsPlainTextDocumentSource object`

              Plain text document content.

              - `type: "text"`

              - `data: string`

                The plain text content.

                minLength: 1

              - `media_type: "text/plain"`

                MIME type of the text content. Must be "text/plain".

            - `BetaManagedAgentsURLDocumentSource object`

              Document referenced by URL.

              - `type: "url"`

              - `url: string`

                URL of the document to fetch.

                minLength: 1

            - `BetaManagedAgentsFileDocumentSource object`

              Document referenced by file ID.

              - `type: "file"`

              - `file_id: string`

                ID of a previously uploaded file.

                minLength: 1

          - `context: optional string or null`

            Additional context about the document for the model.

          - `title: optional string or null`

            The title of the document.

        - `BetaManagedAgentsRedactedBlock object`

          Placeholder for content withheld by Anthropic model policy.

          - `type: "redacted"`

    - `BetaManagedAgentsDeploymentUserDefineOutcomeEvent object`

      An outcome the agent should work toward. The agent begins work on receipt.

      - `type: "user.define_outcome"`

      - `description: string`

        What the agent should produce. This is the task specification.

      - `rubric: BetaManagedAgentsFileRubric or BetaManagedAgentsTextRubric`

        How to grade the outcome, given as inline text or a file reference.

        - `BetaManagedAgentsFileRubric object`

          Rubric referenced by a file uploaded via the Files API.

          - `type: "file"`

          - `file_id: string`

            ID of the rubric file.

        - `BetaManagedAgentsTextRubric object`

          Rubric content provided inline as text.

          - `type: "text"`

          - `content: string`

            Rubric content, in plain text or Markdown. The grader treats it as freeform text.

      - `max_iterations: optional number or null`

        Maximum number of evaluate-and-revise cycles before giving up. Defaults to 3; maximum 20.

        format: int32

    - `BetaManagedAgentsDeploymentSystemMessageEvent object`

      Privileged context for the accompanying turn and all subsequent turns, appended to the session's system context as a `role: "system"` turn rather than replacing the top-level system prompt.

      - `type: "system.message"`

      - `content: array of BetaManagedAgentsSystemContentBlock`

        System content blocks to append. Text-only.

        - `type: "text"`

        - `text: string`

          The text content.

          minLength: 1

  - `metadata: map[string]`

    Arbitrary key-value metadata. Maximum 16 pairs.

  - `name: string`

    Human-readable name.

  - `paused_reason: BetaManagedAgentsDeploymentPausedReason or null`

    Why the deployment is `paused`. Non-null exactly when `status` is `paused`; null otherwise.

    - `BetaManagedAgentsManualDeploymentPausedReason object`

      The caller invoked the pause endpoint on the deployment.

      - `type: "manual"`

    - `BetaManagedAgentsErrorDeploymentPausedReason object`

      A scheduled run failed with an error that auto-pauses the deployment.

      - `type: "error"`

      - `error: BetaManagedAgentsDeploymentPausedReasonErrorObject`

        The failed run's error.

        - `BetaManagedAgentsEnvironmentArchivedDeploymentPausedReasonErrorObject object`

          The deployment's environment was archived.

          - `type: "environment_archived_error"`

        - `BetaManagedAgentsAgentArchivedDeploymentPausedReasonErrorObject object`

          The deployment's agent was archived.

          - `type: "agent_archived_error"`

        - `BetaManagedAgentsEnvironmentNotFoundDeploymentPausedReasonErrorObject object`

          The deployment's environment no longer exists.

          - `type: "environment_not_found_error"`

        - `BetaManagedAgentsVaultNotFoundDeploymentPausedReasonErrorObject object`

          A vault referenced by the deployment no longer exists.

          - `type: "vault_not_found_error"`

        - `BetaManagedAgentsFileNotFoundDeploymentPausedReasonErrorObject object`

          A file resource referenced by the deployment no longer exists.

          - `type: "file_not_found_error"`

        - `BetaManagedAgentsSessionResourceNotFoundDeploymentPausedReasonErrorObject object`

          A referenced resource no longer exists and its kind was not reported.

          - `type: "session_resource_not_found_error"`

        - `BetaManagedAgentsWorkspaceArchivedDeploymentPausedReasonErrorObject object`

          The deployment's workspace was archived.

          - `type: "workspace_archived_error"`

        - `BetaManagedAgentsOrganizationDisabledDeploymentPausedReasonErrorObject object`

          The deployment's organization is disabled.

          - `type: "organization_disabled_error"`

        - `BetaManagedAgentsMemoryStoreArchivedDeploymentPausedReasonErrorObject object`

          A memory store referenced by the deployment is archived.

          - `type: "memory_store_archived_error"`

        - `BetaManagedAgentsSkillNotFoundDeploymentPausedReasonErrorObject object`

          A skill referenced by the deployment's agent no longer exists.

          - `type: "skill_not_found_error"`

        - `BetaManagedAgentsVaultArchivedDeploymentPausedReasonErrorObject object`

          A vault referenced by the deployment is archived.

          - `type: "vault_archived_error"`

        - `BetaManagedAgentsUnknownDeploymentPausedReasonErrorObject object`

          An unrecognized error auto-paused the deployment. A fallback variant; matches a run whose `error.type` is `unknown_error`.

          - `type: "unknown_error"`

        - `BetaManagedAgentsSelfHostedResourcesUnsupportedDeploymentPausedReasonErrorObject object`

          The deployment configures resources, but its environment is self-hosted and cannot mount them.

          - `type: "self_hosted_resources_unsupported_error"`

        - `BetaManagedAgentsMCPEgressBlockedDeploymentPausedReasonErrorObject object`

          An MCP server host used by the deployment's agent is blocked by the environment's network policy.

          - `type: "mcp_egress_blocked_error"`

  - `resources: array of BetaManagedAgentsSessionResourceConfig`

    Resources attached to sessions created from this deployment. Echoes the input minus write-only credentials.

    - `BetaManagedAgentsGitHubRepositoryResourceConfig object`

      A GitHub repository mounted into each session's container. The authorization token is write-only and never returned.

      - `type: "github_repository"`

      - `url: string`

        GitHub URL of the repository.

      - `checkout: optional BetaManagedAgentsBranchCheckout or BetaManagedAgentsCommitCheckout or null`

        Branch or commit to check out. Defaults to the repository's default branch.

        - `BetaManagedAgentsBranchCheckout object`

          - `type: "branch"`

          - `name: string`

            Branch name to check out.

            minLength: 1, maxLength: 255

        - `BetaManagedAgentsCommitCheckout object`

          - `type: "commit"`

          - `sha: string`

            Full commit SHA to check out.

            minLength: 7, maxLength: 64, pattern: ^[0-9a-fA-F]+$

      - `mount_path: optional string or null`

        Mount path in the container. Defaults to `/workspace/<repo-name>`.

    - `BetaManagedAgentsFileResourceConfig object`

      A file mounted into each session's container.

      - `type: "file"`

      - `file_id: string`

        ID of a previously uploaded file.

      - `mount_path: optional string or null`

        Mount path in the container. Defaults to `/mnt/session/uploads/<file_id>`.

    - `BetaManagedAgentsMemoryStoreResourceConfig object`

      A memory store attached to each session created from this deployment.

      - `type: "memory_store"`

      - `memory_store_id: string`

        The memory store ID (`memstore_...`). Must belong to the caller's organization and workspace.

      - `access: optional "read_write" or "read_only" or null`

        Access mode for the mounted store. Defaults to `read_write`. `read_only` mounts the store as a read-only filesystem.

        - `"read_write"`

        - `"read_only"`

      - `instructions: optional string or null`

        Per-attachment guidance for the agent on how to use this store. Rendered into the memory section of the system prompt. Maximum 4096 characters.

  - `schedule: BetaManagedAgentsSchedule or null`

    Recurring cron schedule. When set, the deployment runs on this schedule; when null, it runs only manually. The cron variant includes computed timestamps (upcoming run times and the last run).

    - `type: "cron"`

    - `expression: string`

      5-field POSIX cron expression: minute hour day-of-month month day-of-week (e.g., "0 9 * * 1-5" for weekdays at 9am). Day-of-week is 0-7, where 0 and 7 both mean Sunday. Extended cron syntax (seconds or year fields, and the special characters L, W, #, and ?) is not supported, nor are predefined shortcuts such as @daily.

      minLength: 1, maxLength: 256

    - `timezone: string`

      IANA timezone identifier (e.g., "America/Los_Angeles", "UTC").

      minLength: 1

    - `last_run_at: optional string or null`

      Time the most recent scheduled run actually started. Null until a scheduled run completes; preserved after the deployment is archived. Manual runs do not update this field.

      format: date-time

    - `upcoming_runs_at: optional array of string`

      Up to 5 timestamps of upcoming cron occurrences. Non-empty for active and paused deployments (for a paused deployment, it reflects what the schedule would do if unpaused); empty once the deployment is archived (`archived_at` set). Each occurrence is offset by a small per-schedule jitter, so a run starts at or shortly after its listed time.

  - `status: BetaManagedAgentsDeploymentStatus`

    Computed status of the deployment: `active` or `paused`. Archived deployments report `active` with `archived_at` set.

    - `"active"`

      The deployment is active and can run sessions. Archived deployments also report this status; check `archived_at` to distinguish them.

    - `"paused"`

      The deployment is paused. Autonomous triggers are suppressed; manual runs are still permitted.

  - `updated_at: string`

    Time the deployment was last updated.

    format: date-time

  - `vault_ids: array of string`

    Vault IDs supplying stored credentials for sessions created from this deployment.

  - `budget: optional BetaManagedAgentsBudgetLimit or null`

    Spend ceiling applied to each session created from this deployment. Absent when no budget is set.

    - `type: "limit"`

    - `max_list_cost: BetaMonetaryAmount`

      Maximum list cost the session may accrue. List price is used regardless of any negotiated discount, so the cap triggers at or before the point where the actual charge reaches this amount.

      - `amount: string`

        Amount in minor units of the currency, as an integer decimal string with no leading zeros: "2500" is $25.00 and "50" is fifty cents. The value is a string rather than a number so that no floating-point rounding is ever applied.

        maxLength: 19, pattern: ^(0|[1-9]\d*)$

      - `currency: BetaCurrency`

        Uppercase ISO 4217 currency code. `USD` is the only currency currently supported; the accepted set is closed and grows only when a new currency is priced.
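
The `resources`, `schedule`, and `budget` rules above can be sketched as small client-side helpers. This is a minimal sketch, not an official SDK: the function names and the repository URL are hypothetical, `<repo-name>` is taken from the `{repo}` part of the plain `https://github.com/{owner}/{repo}` URL, and the cron check only tests the shape of the expression (it does not check value ranges).

```python
import re
from decimal import Decimal
from typing import Optional

# Pattern and length limit for `max_list_cost.amount`, as listed above.
AMOUNT_PATTERN = re.compile(r"(0|[1-9]\d*)")
AMOUNT_MAX_LENGTH = 19


def usd_budget(dollars: str) -> dict:
    """Hypothetical helper: build a `budget` object from a dollar string."""
    cents = Decimal(dollars) * 100  # Decimal avoids floating-point rounding
    if cents != cents.to_integral_value():
        raise ValueError("amount must be a whole number of cents")
    amount = str(int(cents))
    if len(amount) > AMOUNT_MAX_LENGTH or not AMOUNT_PATTERN.fullmatch(amount):
        raise ValueError("amount must be a non-negative integer of at most 19 digits")
    return {"type": "limit", "max_list_cost": {"amount": amount, "currency": "USD"}}


def effective_mount_path(resource: dict) -> Optional[str]:
    """Hypothetical helper: return `mount_path`, or its documented default."""
    if resource.get("mount_path"):
        return resource["mount_path"]
    if resource["type"] == "github_repository":
        # The URL has the form https://github.com/{owner}/{repo}.
        name = resource["url"].rstrip("/").rsplit("/", 1)[-1]
        return f"/workspace/{name}"
    if resource["type"] == "file":
        return f"/mnt/session/uploads/{resource['file_id']}"
    return None  # memory stores have no `mount_path` field


def looks_like_supported_cron(expression: str) -> bool:
    """Hypothetical shape check: five fields, no L, W, #, ?, or @shortcuts."""
    fields = expression.split()
    return len(fields) == 5 and not re.search(r"[LW#?@]", expression)


print(usd_budget("25.00")["max_list_cost"]["amount"])  # 2500
repo = {"type": "github_repository", "url": "https://github.com/example/reports"}
print(effective_mount_path(repo))  # /workspace/reports
print(looks_like_supported_cron("0 9 * * 1-5"))  # True
print(looks_like_supported_cron("@daily"))  # False
```

A local check like this can catch obvious mistakes early, but the server remains the authority on which expressions and amounts it accepts.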

### Beta Managed Agents Deployment Initial Event

- `BetaManagedAgentsDeploymentInitialEvent = BetaManagedAgentsDeploymentUserMessageEvent or BetaManagedAgentsDeploymentUserDefineOutcomeEvent or BetaManagedAgentsDeploymentSystemMessageEvent`

  An event sent to a session immediately after it is created. Supports `user.message`, `user.define_outcome`, and `system.message`.

  - `BetaManagedAgentsDeploymentUserMessageEvent object`

    A user message sent to the session.

    - `type: "user.message"`

    - `content: array of BetaManagedAgentsTextBlock or BetaManagedAgentsImageBlock or BetaManagedAgentsDocumentBlock or BetaManagedAgentsRedactedBlock`

      Array of content blocks for the user message.

      - `BetaManagedAgentsTextBlock object`

        Regular text content.

        - `type: "text"`

        - `text: string`

          The text content.

          minLength: 1

      - `BetaManagedAgentsImageBlock object`

        Image content, specified directly as base64 data or referenced by URL or file ID.

        - `type: "image"`

        - `source: BetaManagedAgentsBase64ImageSource or BetaManagedAgentsURLImageSource or BetaManagedAgentsFileImageSource`

          The source of the image data.

          - `BetaManagedAgentsBase64ImageSource object`

            Base64-encoded image data.

            - `type: "base64"`

            - `data: string`

              Base64-encoded image data.

              minLength: 1

            - `media_type: string`

              MIME type of the image (e.g., "image/png", "image/jpeg", "image/gif", "image/webp").

              minLength: 1

          - `BetaManagedAgentsURLImageSource object`

            Image referenced by URL.

            - `type: "url"`

            - `url: string`

              URL of the image to fetch.

              minLength: 1

          - `BetaManagedAgentsFileImageSource object`

            Image referenced by file ID.

            - `type: "file"`

            - `file_id: string`

              ID of a previously uploaded file.

              minLength: 1

      - `BetaManagedAgentsDocumentBlock object`

        Document content, specified directly as base64 data or plain text, or referenced by URL or file ID.

        - `type: "document"`

        - `source: BetaManagedAgentsBase64DocumentSource or BetaManagedAgentsPlainTextDocumentSource or BetaManagedAgentsURLDocumentSource or BetaManagedAgentsFileDocumentSource`

          The source of the document data.

          - `BetaManagedAgentsBase64DocumentSource object`

            Base64-encoded document data.

            - `type: "base64"`

            - `data: string`

              Base64-encoded document data.

              minLength: 1

            - `media_type: string`

              MIME type of the document (e.g., "application/pdf").

              minLength: 1

          - `BetaManagedAgentsPlainTextDocumentSource object`

            Plain text document content.

            - `type: "text"`

            - `data: string`

              The plain text content.

              minLength: 1

            - `media_type: "text/plain"`

              MIME type of the text content. Must be "text/plain".

          - `BetaManagedAgentsURLDocumentSource object`

            Document referenced by URL.

            - `type: "url"`

            - `url: string`

              URL of the document to fetch.

              minLength: 1

          - `BetaManagedAgentsFileDocumentSource object`

            Document referenced by file ID.

            - `type: "file"`

            - `file_id: string`

              ID of a previously uploaded file.

              minLength: 1

        - `context: optional string or null`

          Additional context about the document for the model.

        - `title: optional string or null`

          The title of the document.

      - `BetaManagedAgentsRedactedBlock object`

        Placeholder for content withheld by Anthropic model policy.

        - `type: "redacted"`

  - `BetaManagedAgentsDeploymentUserDefineOutcomeEvent object`

    An outcome the agent should work toward. The agent begins work on receipt.

    - `type: "user.define_outcome"`

    - `description: string`

      What the agent should produce. This is the task specification.

    - `rubric: BetaManagedAgentsFileRubric or BetaManagedAgentsTextRubric`

      How to grade the outcome, given as inline text or a file reference.

      - `BetaManagedAgentsFileRubric object`

        Rubric referenced by a file uploaded via the Files API.

        - `type: "file"`

        - `file_id: string`

          ID of the rubric file.

      - `BetaManagedAgentsTextRubric object`

        Rubric content provided inline as text.

        - `type: "text"`

        - `content: string`

          Rubric content, in plain text or Markdown. The grader treats it as freeform text.

    - `max_iterations: optional number or null`

      Maximum number of evaluate-and-revise cycles before giving up. Defaults to 3; maximum 20.

      format: int32

  - `BetaManagedAgentsDeploymentSystemMessageEvent object`

    Privileged context for the accompanying turn and all subsequent turns, appended to the session's system context as a `role: "system"` turn rather than replacing the top-level system prompt.

    - `type: "system.message"`

    - `content: array of BetaManagedAgentsSystemContentBlock`

      System content blocks to append. Text-only.

      - `type: "text"`

      - `text: string`

        The text content.

        minLength: 1
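
Each variant of this union is identified by its `type` field, so a client can branch on it when reading `initial_events`. A minimal sketch, assuming the event has already been parsed from JSON into a dict; `describe_event` and the sample values are hypothetical, and treating a null `max_iterations` as the default of 3 is an assumption.

```python
DEFAULT_MAX_ITERATIONS = 3  # documented default for `max_iterations`


def describe_event(event: dict) -> str:
    """Hypothetical helper: return a one-line summary of an initial event."""
    kind = event["type"]
    if kind == "user.message":
        # Blocks are text, image, document, or redacted.
        block_types = ", ".join(block["type"] for block in event["content"])
        return f"user message ({block_types})"
    if kind == "user.define_outcome":
        iterations = event.get("max_iterations")
        if iterations is None:  # assumption: absent or null means the default
            iterations = DEFAULT_MAX_ITERATIONS
        rubric_type = event["rubric"]["type"]  # "file" or "text"
        return f"outcome ({rubric_type} rubric, up to {iterations} iterations)"
    if kind == "system.message":
        # System content blocks are text-only.
        return "system context: " + " ".join(b["text"] for b in event["content"])
    raise ValueError(f"unsupported event type: {kind}")


outcome = {
    "type": "user.define_outcome",
    "description": "Write a weekly summary.",
    "rubric": {"type": "text", "content": "Covers every open issue."},
}
print(describe_event(outcome))  # outcome (text rubric, up to 3 iterations)
```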

### Beta Managed Agents Deployment Initial Event Params

- `BetaManagedAgentsDeploymentInitialEventParams = BetaManagedAgentsUserMessageEventParams or BetaManagedAgentsUserDefineOutcomeEventParams or BetaManagedAgentsSystemMessageEventParams`

  An event sent to a session immediately after it is created. Supports `user.message`, `user.define_outcome`, and `system.message`.

  - `BetaManagedAgentsUserMessageEventParams object`

    Parameters for sending a user message to the session.

    - `type: "user.message"`

    - `content: array of BetaManagedAgentsTextBlock or BetaManagedAgentsImageBlock or BetaManagedAgentsDocumentBlock or BetaManagedAgentsRedactedBlock`

      Array of content blocks for the user message.

      - `BetaManagedAgentsTextBlock object`

        Regular text content.

        - `type: "text"`

        - `text: string`

          The text content.

          minLength: 1

      - `BetaManagedAgentsImageBlock object`

        Image content, specified directly as base64 data or referenced by URL or file ID.

        - `type: "image"`

        - `source: BetaManagedAgentsBase64ImageSource or BetaManagedAgentsURLImageSource or BetaManagedAgentsFileImageSource`

          The source of the image data.

          - `BetaManagedAgentsBase64ImageSource object`

            Base64-encoded image data.

            - `type: "base64"`

            - `data: string`

              Base64-encoded image data.

              minLength: 1

            - `media_type: string`

              MIME type of the image (e.g., "image/png", "image/jpeg", "image/gif", "image/webp").

              minLength: 1

          - `BetaManagedAgentsURLImageSource object`

            Image referenced by URL.

            - `type: "url"`

            - `url: string`

              URL of the image to fetch.

              minLength: 1

          - `BetaManagedAgentsFileImageSource object`

            Image referenced by file ID.

            - `type: "file"`

            - `file_id: string`

              ID of a previously uploaded file.

              minLength: 1

      - `BetaManagedAgentsDocumentBlock object`

        Document content, specified directly as base64 data or plain text, or referenced by URL or file ID.

        - `type: "document"`

        - `source: BetaManagedAgentsBase64DocumentSource or BetaManagedAgentsPlainTextDocumentSource or BetaManagedAgentsURLDocumentSource or BetaManagedAgentsFileDocumentSource`

          The source of the document data.

          - `BetaManagedAgentsBase64DocumentSource object`

            Base64-encoded document data.

            - `type: "base64"`

            - `data: string`

              Base64-encoded document data.

              minLength: 1

            - `media_type: string`

              MIME type of the document (e.g., "application/pdf").

              minLength: 1

          - `BetaManagedAgentsPlainTextDocumentSource object`

            Plain text document content.

            - `type: "text"`

            - `data: string`

              The plain text content.

              minLength: 1

            - `media_type: "text/plain"`

              MIME type of the text content. Must be "text/plain".

          - `BetaManagedAgentsURLDocumentSource object`

            Document referenced by URL.

            - `type: "url"`

            - `url: string`

              URL of the document to fetch.

              minLength: 1

          - `BetaManagedAgentsFileDocumentSource object`

            Document referenced by file ID.

            - `type: "file"`

            - `file_id: string`

              ID of a previously uploaded file.

              minLength: 1

        - `context: optional string or null`

          Additional context about the document for the model.

        - `title: optional string or null`

          The title of the document.

      - `BetaManagedAgentsRedactedBlock object`

        Placeholder for content withheld by Anthropic model policy.

        - `type: "redacted"`

  - `BetaManagedAgentsUserDefineOutcomeEventParams object`

    Parameters for defining an outcome the agent should work toward. The agent begins work on receipt.

    - `type: "user.define_outcome"`

    - `description: string`

      What the agent should produce. This is the task specification.

    - `rubric: BetaManagedAgentsFileRubricParams or BetaManagedAgentsTextRubricParams`

      How to grade the outcome, given as inline text or a file reference.

      - `BetaManagedAgentsFileRubricParams object`

        Rubric referenced by a file uploaded via the Files API.

        - `type: "file"`

        - `file_id: string`

          ID of the rubric file.

      - `BetaManagedAgentsTextRubricParams object`

        Rubric content provided inline as text.

        - `type: "text"`

        - `content: string`

          Rubric content, in plain text or Markdown. The grader treats it as freeform text. Maximum 262144 characters.

          maxLength: 262144

    - `max_iterations: optional number or null`

      Maximum number of evaluate-and-revise cycles before giving up. Defaults to 3; maximum 20.

      format: int32

  - `BetaManagedAgentsSystemMessageEventParams object`

    Privileged context for the accompanying turn and all subsequent turns, appended to the session's system context as a `role: "system"` turn rather than replacing the top-level system prompt. At most one per request: it must be the final event and immediately follow the `user.message`, `user.tool_result`, or `user.custom_tool_result` it accompanies. Only supported on models that accept mid-conversation system messages.

    - `type: "system.message"`

    - `content: array of BetaManagedAgentsSystemContentBlock`

      System content blocks to append. Text-only.

      - `type: "text"`

      - `text: string`

        The text content.

        minLength: 1
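
The ordering rule for `system.message` (at most one, last in the list, directly after the event it accompanies) can be checked before sending a request. A minimal sketch under those stated rules; `check_system_message_order`, the message text, and the file ID are hypothetical, and model support for mid-conversation system messages is not checked.

```python
# Event types a `system.message` may immediately follow, per the description above.
ALLOWED_PREDECESSORS = {"user.message", "user.tool_result", "user.custom_tool_result"}


def check_system_message_order(events: list) -> None:
    """Hypothetical helper: raise ValueError if the ordering rule is broken."""
    positions = [i for i, e in enumerate(events) if e["type"] == "system.message"]
    if not positions:
        return  # no system message, nothing to check
    if len(positions) > 1:
        raise ValueError("at most one system.message is allowed per request")
    index = positions[0]
    if index != len(events) - 1:
        raise ValueError("system.message must be the final event")
    if index == 0 or events[index - 1]["type"] not in ALLOWED_PREDECESSORS:
        raise ValueError("system.message must follow the event it accompanies")


initial_events = [
    {
        "type": "user.message",
        "content": [
            {"type": "text", "text": "Summarize the attached report."},
            {
                "type": "document",
                # Hypothetical placeholder for a previously uploaded file's ID.
                "source": {"type": "file", "file_id": "example-file-id"},
                "title": "Quarterly report",
            },
        ],
    },
    {
        "type": "system.message",
        "content": [{"type": "text", "text": "Keep the summary under one page."}],
    },
]
check_system_message_order(initial_events)  # passes without raising
```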

### Beta Managed Agents Deployment Paused Reason

- `BetaManagedAgentsDeploymentPausedReason = BetaManagedAgentsManualDeploymentPausedReason or BetaManagedAgentsErrorDeploymentPausedReason`

  Why a deployment is paused. Non-null exactly when `status` is `paused`.

  - `BetaManagedAgentsManualDeploymentPausedReason object`

    The caller invoked the pause endpoint on the deployment.

    - `type: "manual"`

  - `BetaManagedAgentsErrorDeploymentPausedReason object`

    A scheduled run failed with an error that auto-pauses the deployment.

    - `type: "error"`

    - `error: BetaManagedAgentsDeploymentPausedReasonErrorObject`

      The failed run's error.

      - `BetaManagedAgentsEnvironmentArchivedDeploymentPausedReasonErrorObject object`

        The deployment's environment was archived.

        - `type: "environment_archived_error"`

      - `BetaManagedAgentsAgentArchivedDeploymentPausedReasonErrorObject object`

        The deployment's agent was archived.

        - `type: "agent_archived_error"`

      - `BetaManagedAgentsEnvironmentNotFoundDeploymentPausedReasonErrorObject object`

        The deployment's environment no longer exists.

        - `type: "environment_not_found_error"`

      - `BetaManagedAgentsVaultNotFoundDeploymentPausedReasonErrorObject object`

        A vault referenced by the deployment no longer exists.

        - `type: "vault_not_found_error"`

      - `BetaManagedAgentsFileNotFoundDeploymentPausedReasonErrorObject object`

        A file resource referenced by the deployment no longer exists.

        - `type: "file_not_found_error"`

      - `BetaManagedAgentsSessionResourceNotFoundDeploymentPausedReasonErrorObject object`

        A referenced resource no longer exists and its kind was not reported.

        - `type: "session_resource_not_found_error"`

      - `BetaManagedAgentsWorkspaceArchivedDeploymentPausedReasonErrorObject object`

        The deployment's workspace was archived.

        - `type: "workspace_archived_error"`

      - `BetaManagedAgentsOrganizationDisabledDeploymentPausedReasonErrorObject object`

        The deployment's organization is disabled.

        - `type: "organization_disabled_error"`

      - `BetaManagedAgentsMemoryStoreArchivedDeploymentPausedReasonErrorObject object`

        A memory store referenced by the deployment is archived.

        - `type: "memory_store_archived_error"`

      - `BetaManagedAgentsSkillNotFoundDeploymentPausedReasonErrorObject object`

        A skill referenced by the deployment's agent no longer exists.

        - `type: "skill_not_found_error"`

      - `BetaManagedAgentsVaultArchivedDeploymentPausedReasonErrorObject object`

        A vault referenced by the deployment is archived.

        - `type: "vault_archived_error"`

      - `BetaManagedAgentsUnknownDeploymentPausedReasonErrorObject object`

        An unrecognized error auto-paused the deployment. A fallback variant; matches a run whose `error.type` is `unknown_error`.

        - `type: "unknown_error"`

      - `BetaManagedAgentsSelfHostedResourcesUnsupportedDeploymentPausedReasonErrorObject object`

        The deployment configures resources, but its environment is self-hosted and cannot mount them.

        - `type: "self_hosted_resources_unsupported_error"`

      - `BetaManagedAgentsMCPEgressBlockedDeploymentPausedReasonErrorObject object`

        An MCP server host used by the deployment's agent is blocked by the environment's network policy.

        - `type: "mcp_egress_blocked_error"`
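
Since `paused_reason` is non-null exactly when `status` is `paused`, a client can read the two fields together to tell a manual pause from an auto-pause. A minimal sketch, assuming the deployment has been parsed from JSON into a dict; `explain_pause` and its return strings are hypothetical.

```python
from typing import Optional


def explain_pause(deployment: dict) -> Optional[str]:
    """Hypothetical helper: describe why a deployment is paused, or return None."""
    reason = deployment.get("paused_reason")
    if deployment["status"] != "paused":
        return None  # `paused_reason` is null for any other status
    if reason["type"] == "manual":
        return "paused by a call to the pause endpoint"
    if reason["type"] == "error":
        # The nested object carries the failed run's error type.
        return f"auto-paused after a failed run: {reason['error']['type']}"
    raise ValueError(f"unsupported paused reason: {reason['type']}")


deployment = {
    "status": "paused",
    "paused_reason": {"type": "error", "error": {"type": "vault_archived_error"}},
}
print(explain_pause(deployment))  # auto-paused after a failed run: vault_archived_error
```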

### Beta Managed Agents Deployment Paused Reason Error Object

- `BetaManagedAgentsDeploymentPausedReasonErrorObject = BetaManagedAgentsEnvironmentArchivedDeploymentPausedReasonErrorObject or BetaManagedAgentsAgentArchivedDeploymentPausedReasonErrorObject or BetaManagedAgentsEnvironmentNotFoundDeploymentPausedReasonErrorObject or 11 more`

  The error that triggered an auto-pause. Matches the failed run's `error.type`.

  - `BetaManagedAgentsEnvironmentArchivedDeploymentPausedReasonErrorObject object`

    The deployment's environment was archived.

    - `type: "environment_archived_error"`

  - `BetaManagedAgentsAgentArchivedDeploymentPausedReasonErrorObject object`

    The deployment's agent was archived.

    - `type: "agent_archived_error"`

  - `BetaManagedAgentsEnvironmentNotFoundDeploymentPausedReasonErrorObject object`

    The deployment's environment no longer exists.

    - `type: "environment_not_found_error"`

  - `BetaManagedAgentsVaultNotFoundDeploymentPausedReasonErrorObject object`

    A vault referenced by the deployment no longer exists.

    - `type: "vault_not_found_error"`

  - `BetaManagedAgentsFileNotFoundDeploymentPausedReasonErrorObject object`

    A file resource referenced by the deployment no longer exists.

    - `type: "file_not_found_error"`

  - `BetaManagedAgentsSessionResourceNotFoundDeploymentPausedReasonErrorObject object`

    A referenced resource no longer exists and its kind was not reported.

    - `type: "session_resource_not_found_error"`

  - `BetaManagedAgentsWorkspaceArchivedDeploymentPausedReasonErrorObject object`

    The deployment's workspace was archived.

    - `type: "workspace_archived_error"`

  - `BetaManagedAgentsOrganizationDisabledDeploymentPausedReasonErrorObject object`

    The deployment's organization is disabled.

    - `type: "organization_disabled_error"`

  - `BetaManagedAgentsMemoryStoreArchivedDeploymentPausedReasonErrorObject object`

    A memory store referenced by the deployment is archived.

    - `type: "memory_store_archived_error"`

  - `BetaManagedAgentsSkillNotFoundDeploymentPausedReasonErrorObject object`

    A skill referenced by the deployment's agent no longer exists.

    - `type: "skill_not_found_error"`

  - `BetaManagedAgentsVaultArchivedDeploymentPausedReasonErrorObject object`

    A vault referenced by the deployment is archived.

    - `type: "vault_archived_error"`

  - `BetaManagedAgentsUnknownDeploymentPausedReasonErrorObject object`

    An unrecognized error auto-paused the deployment. A fallback variant; matches a run whose `error.type` is `unknown_error`.

    - `type: "unknown_error"`

  - `BetaManagedAgentsSelfHostedResourcesUnsupportedDeploymentPausedReasonErrorObject object`

    The deployment configures resources, but its environment is self-hosted and cannot mount them.

    - `type: "self_hosted_resources_unsupported_error"`

  - `BetaManagedAgentsMCPEgressBlockedDeploymentPausedReasonErrorObject object`

    An MCP server host used by the deployment's agent is blocked by the environment's network policy.

    - `type: "mcp_egress_blocked_error"`
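
One way to act on these variants is to map each `type` to the part of the configuration worth inspecting first. A minimal sketch: the grouping is an assumption inferred from the descriptions above, not part of the API, and `AREA_BY_ERROR` and `area_to_inspect` are hypothetical names.

```python
# Assumed grouping, inferred from each variant's description.
AREA_BY_ERROR = {
    "environment_archived_error": "environment",
    "environment_not_found_error": "environment",
    "self_hosted_resources_unsupported_error": "environment",
    "mcp_egress_blocked_error": "environment network policy",
    "agent_archived_error": "agent",
    "skill_not_found_error": "agent",
    "vault_not_found_error": "vaults",
    "vault_archived_error": "vaults",
    "file_not_found_error": "resources",
    "session_resource_not_found_error": "resources",
    "memory_store_archived_error": "resources",
    "workspace_archived_error": "workspace",
    "organization_disabled_error": "organization",
}


def area_to_inspect(error: dict) -> str:
    """Hypothetical helper: name the area to check for an auto-pause error."""
    # `unknown_error` and any unlisted type fall through to the failed run itself.
    return AREA_BY_ERROR.get(error["type"], "failed run")


print(area_to_inspect({"type": "skill_not_found_error"}))  # agent
print(area_to_inspect({"type": "unknown_error"}))  # failed run
```

Using a default instead of raising keeps the lookup working for the `unknown_error` fallback variant.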

### Beta Managed Agents Deployment Status

- `BetaManagedAgentsDeploymentStatus = "active" or "paused"`

  Lifecycle status of a deployment.

  - `"active"`

    The deployment is active and can run sessions. Archived deployments also report this status; check `archived_at` to distinguish them.

  - `"paused"`

    The deployment is paused. Autonomous triggers are suppressed; manual runs are still permitted.
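
Because archived deployments still report `active`, `status` alone does not identify the lifecycle state. A minimal sketch that checks `archived_at` first; `effective_state` and `runs_on_schedule` are hypothetical names, the `"archived"` label is not an API value, and the timestamp is a placeholder.

```python
def effective_state(deployment: dict) -> str:
    """Hypothetical helper: return "archived", "active", or "paused"."""
    # Check `archived_at` first, since archived deployments report `active`.
    if deployment.get("archived_at") is not None:
        return "archived"
    return deployment["status"]


def runs_on_schedule(deployment: dict) -> bool:
    """Hypothetical helper: whether scheduled runs are expected to start."""
    # A null `schedule` means manual-only, and pausing suppresses autonomous triggers.
    has_schedule = deployment.get("schedule") is not None
    return has_schedule and effective_state(deployment) == "active"


archived = {"status": "active", "archived_at": "2026-01-01T00:00:00Z", "schedule": None}
print(effective_state(archived))  # archived
print(runs_on_schedule(archived))  # False
```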

### Beta Managed Agents Deployment System Message Event

- `BetaManagedAgentsDeploymentSystemMessageEvent object`

  Privileged context for the accompanying turn and all subsequent turns, appended to the session's system context as a `role: "system"` turn rather than replacing the top-level system prompt.

  - `type: "system.message"`

  - `content: array of BetaManagedAgentsSystemContentBlock`

    System content blocks to append. Text-only.

    - `type: "text"`

    - `text: string`

      The text content.

      minLength: 1
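
A minimal sketch of an object with this shape, enforcing the text-only and `minLength: 1` constraints; `system_message` and the sample text are hypothetical.

```python
import json


def system_message(*texts: str) -> dict:
    """Hypothetical helper: build a `system.message` event from plain strings."""
    if any(len(text) < 1 for text in texts):
        raise ValueError("each text block needs at least one character")
    # System content is text-only, so every block has type "text".
    blocks = [{"type": "text", "text": text} for text in texts]
    return {"type": "system.message", "content": blocks}


event = system_message("Answer in French.")
print(json.dumps(event, indent=2))
```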

### Beta Managed Agents Deployment User Define Outcome Event

- `BetaManagedAgentsDeploymentUserDefineOutcomeEvent object`

  An outcome the agent should work toward. The agent begins work on receipt.

  - `type: "user.define_outcome"`

  - `description: string`

    What the agent should produce. This is the task specification.

  - `rubric: BetaManagedAgentsFileRubric or BetaManagedAgentsTextRubric`

    How to grade the outcome, given as inline text or a file reference.

    - `BetaManagedAgentsFileRubric object`

      Rubric referenced by a file uploaded via the Files API.

      - `type: "file"`

      - `file_id: string`

        ID of the rubric file.

    - `BetaManagedAgentsTextRubric object`

      Rubric content provided inline as text.

      - `type: "text"`

      - `content: string`

        Rubric content, in plain text or Markdown. The grader treats it as freeform text.

  - `max_iterations: optional number or null`

    Maximum number of evaluation-and-revision cycles before giving up. Defaults to 3; the maximum is 20.

    format: int32
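
A minimal sketch of assembling this event with either rubric variant. The helper names, the sample strings, and the file ID `file_example` are hypothetical; the field names and the limit of 20 come from the schema above.

```python
from typing import Any, Optional


def text_rubric(content: str) -> dict[str, str]:
    """Hypothetical helper: rubric provided inline."""
    return {"type": "text", "content": content}


def file_rubric(file_id: str) -> dict[str, str]:
    """Hypothetical helper: rubric referenced by file ID."""
    return {"type": "file", "file_id": file_id}


def define_outcome_event(
    description: str,
    rubric: dict[str, str],
    max_iterations: Optional[int] = None,
) -> dict[str, Any]:
    """Hypothetical helper: build a user.define_outcome event."""
    event: dict[str, Any] = {
        "type": "user.define_outcome",
        "description": description,
        "rubric": rubric,
    }
    # The field is left out when unset so the documented default (3) applies.
    if max_iterations is not None:
        if max_iterations > 20:
            raise ValueError("max_iterations must be at most 20")
        event["max_iterations"] = max_iterations
    return event


# Illustrative values only; "file_example" is a placeholder ID.
inline = define_outcome_event(
    "Write a summary of open issues.",
    text_rubric("Every open issue is listed exactly once."),
    max_iterations=5,
)
from_file = define_outcome_event(
    "Write a summary of open issues.", file_rubric("file_example")
)
```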

### Beta Managed Agents Deployment User Message Event

- `BetaManagedAgentsDeploymentUserMessageEvent object`

  A user message sent to the session.

  - `type: "user.message"`

  - `content: array of BetaManagedAgentsTextBlock or BetaManagedAgentsImageBlock or BetaManagedAgentsDocumentBlock or BetaManagedAgentsRedactedBlock`

    Array of content blocks for the user message.

    - `BetaManagedAgentsTextBlock object`

      Regular text content.

      - `type: "text"`

      - `text: string`

        The text content.

        minLength: 1

    - `BetaManagedAgentsImageBlock object`

      Image content, specified directly as base64 data or referenced by URL or file ID.

      - `type: "image"`

      - `source: BetaManagedAgentsBase64ImageSource or BetaManagedAgentsURLImageSource or BetaManagedAgentsFileImageSource`

        The source of the image data.

        - `BetaManagedAgentsBase64ImageSource object`

          Base64-encoded image data.

          - `type: "base64"`

          - `data: string`

            Base64-encoded image data.

            minLength: 1

          - `media_type: string`

            MIME type of the image (e.g., "image/png", "image/jpeg", "image/gif", "image/webp").

            minLength: 1

        - `BetaManagedAgentsURLImageSource object`

          Image referenced by URL.

          - `type: "url"`

          - `url: string`

            URL of the image to fetch.

            minLength: 1

        - `BetaManagedAgentsFileImageSource object`

          Image referenced by file ID.

          - `type: "file"`

          - `file_id: string`

            ID of a previously uploaded file.

            minLength: 1

    - `BetaManagedAgentsDocumentBlock object`

      Document content, specified directly as base64 data or plain text, or referenced by URL or file ID.

      - `type: "document"`

      - `source: BetaManagedAgentsBase64DocumentSource or BetaManagedAgentsPlainTextDocumentSource or BetaManagedAgentsURLDocumentSource or BetaManagedAgentsFileDocumentSource`

        The source of the document data.

        - `BetaManagedAgentsBase64DocumentSource object`

          Base64-encoded document data.

          - `type: "base64"`

          - `data: string`

            Base64-encoded document data.

            minLength: 1

          - `media_type: string`

            MIME type of the document (e.g., "application/pdf").

            minLength: 1

        - `BetaManagedAgentsPlainTextDocumentSource object`

          Plain text document content.

          - `type: "text"`

          - `data: string`

            The plain text content.

            minLength: 1

          - `media_type: "text/plain"`

            MIME type of the text content. Must be "text/plain".

        - `BetaManagedAgentsURLDocumentSource object`

          Document referenced by URL.

          - `type: "url"`

          - `url: string`

            URL of the document to fetch.

            minLength: 1

        - `BetaManagedAgentsFileDocumentSource object`

          Document referenced by file ID.

          - `type: "file"`

          - `file_id: string`

            ID of a previously uploaded file.

            minLength: 1

      - `context: optional string or null`

        Additional context about the document for the model.

      - `title: optional string or null`

        The title of the document.

    - `BetaManagedAgentsRedactedBlock object`

      Placeholder for content withheld by Anthropic model policy.

      - `type: "redacted"`
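
A minimal sketch of a user message that combines a text block, a base64 image, and a plain-text document. The helper names and all sample values are hypothetical, and standard (not URL-safe) base64 is an assumption.

```python
import base64
from typing import Any, Optional


def text_block(text: str) -> dict[str, Any]:
    """Hypothetical helper: regular text content."""
    return {"type": "text", "text": text}


def base64_image_block(data: bytes, media_type: str) -> dict[str, Any]:
    """Hypothetical helper: image content embedded as base64."""
    # Assumption: the standard base64 alphabet is expected.
    encoded = base64.b64encode(data).decode("ascii")
    return {
        "type": "image",
        "source": {"type": "base64", "data": encoded, "media_type": media_type},
    }


def plain_text_document_block(
    data: str, title: Optional[str] = None
) -> dict[str, Any]:
    """Hypothetical helper: document content embedded as plain text."""
    block: dict[str, Any] = {
        "type": "document",
        "source": {"type": "text", "data": data, "media_type": "text/plain"},
    }
    # title sits on the block itself, not inside source.
    if title is not None:
        block["title"] = title
    return block


# Illustrative values only; the bytes below are not a real PNG.
message = {
    "type": "user.message",
    "content": [
        text_block("Compare the chart with the notes."),
        base64_image_block(b"abc", "image/png"),
        plain_text_document_block("Q1 notes", title="Notes"),
    ],
}
```

The outer `type` selects the block variant, and the nested `source.type` selects how the data is supplied.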

### Beta Managed Agents Environment Archived Deployment Paused Reason Error Object

- `BetaManagedAgentsEnvironmentArchivedDeploymentPausedReasonErrorObject object`

  The deployment's environment was archived.

  - `type: "environment_archived_error"`

### Beta Managed Agents Environment Not Found Deployment Paused Reason Error Object

- `BetaManagedAgentsEnvironmentNotFoundDeploymentPausedReasonErrorObject object`

  The deployment's environment no longer exists.

  - `type: "environment_not_found_error"`

### Beta Managed Agents Error Deployment Paused Reason

- `BetaManagedAgentsErrorDeploymentPausedReason object`

  A scheduled run failed with an error that automatically pauses the deployment.

  - `type: "error"`

  - `error: BetaManagedAgentsDeploymentPausedReasonErrorObject`

    The failed run's error.

    - `BetaManagedAgentsEnvironmentArchivedDeploymentPausedReasonErrorObject object`

      The deployment's environment was archived.

      - `type: "environment_archived_error"`

    - `BetaManagedAgentsAgentArchivedDeploymentPausedReasonErrorObject object`

      The deployment's agent was archived.

      - `type: "agent_archived_error"`

    - `BetaManagedAgentsEnvironmentNotFoundDeploymentPausedReasonErrorObject object`

      The deployment's environment no longer exists.

      - `type: "environment_not_found_error"`

    - `BetaManagedAgentsVaultNotFoundDeploymentPausedReasonErrorObject object`

      A vault referenced by the deployment no longer exists.

      - `type: "vault_not_found_error"`

    - `BetaManagedAgentsFileNotFoundDeploymentPausedReasonErrorObject object`

      A file resource referenced by the deployment no longer exists.

      - `type: "file_not_found_error"`

    - `BetaManagedAgentsSessionResourceNotFoundDeploymentPausedReasonErrorObject object`

      A referenced resource no longer exists, and its kind was not reported.

      - `type: "session_resource_not_found_error"`

    - `BetaManagedAgentsWorkspaceArchivedDeploymentPausedReasonErrorObject object`

      The deployment's workspace was archived.

      - `type: "workspace_archived_error"`

    - `BetaManagedAgentsOrganizationDisabledDeploymentPausedReasonErrorObject object`

      The deployment's organization is disabled.

      - `type: "organization_disabled_error"`

    - `BetaManagedAgentsMemoryStoreArchivedDeploymentPausedReasonErrorObject object`

      A memory store referenced by the deployment is archived.

      - `type: "memory_store_archived_error"`

    - `BetaManagedAgentsSkillNotFoundDeploymentPausedReasonErrorObject object`

      A skill referenced by the deployment's agent no longer exists.

      - `type: "skill_not_found_error"`

    - `BetaManagedAgentsVaultArchivedDeploymentPausedReasonErrorObject object`

      A vault referenced by the deployment is archived.

      - `type: "vault_archived_error"`

    - `BetaManagedAgentsUnknownDeploymentPausedReasonErrorObject object`

      An unrecognized error auto-paused the deployment. This fallback variant matches a run whose `error.type` is `unknown_error`.

      - `type: "unknown_error"`

    - `BetaManagedAgentsSelfHostedResourcesUnsupportedDeploymentPausedReasonErrorObject object`

      The deployment configures resources, but its environment is self-hosted and cannot mount them.

      - `type: "self_hosted_resources_unsupported_error"`

    - `BetaManagedAgentsMCPEgressBlockedDeploymentPausedReasonErrorObject object`

      An MCP server host used by the deployment's agent is blocked by the environment's network policy.

      - `type: "mcp_egress_blocked_error"`
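
A client can branch on `error.type` to decide how to report the pause. The following is a minimal sketch: the helper name and the category labels are hypothetical and not part of the API, and only the `type` strings come from the list above.

```python
from typing import Any, Mapping

# Hypothetical categories for types that share no common suffix.
_OTHER_CATEGORIES = {
    "organization_disabled_error": "disabled",
    "self_hosted_resources_unsupported_error": "configuration",
    "mcp_egress_blocked_error": "network_policy",
}


def classify_pause_error(reason: Mapping[str, Any]) -> str:
    """Hypothetical helper: group an error paused reason into a category."""
    error_type = reason["error"]["type"]
    if error_type.endswith("_archived_error"):
        return "archived"
    if error_type.endswith("_not_found_error"):
        return "missing"
    # unknown_error and any type not handled above fall through here.
    return _OTHER_CATEGORIES.get(error_type, "unknown")
```

Falling back to a default category lets the client handle a type it does not recognize instead of failing on it.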

### Beta Managed Agents File Not Found Deployment Paused Reason Error Object

- `BetaManagedAgentsFileNotFoundDeploymentPausedReasonErrorObject object`

  A file resource referenced by the deployment no longer exists.

  - `type: "file_not_found_error"`

### Beta Managed Agents File Resource Config

- `BetaManagedAgentsFileResourceConfig object`

  A file mounted into each session's container.

  - `type: "file"`

  - `file_id: string`

    ID of a previously uploaded file.

  - `mount_path: optional string or null`

    Mount path in the container. Defaults to `/mnt/session/uploads/<file_id>`.
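
A minimal sketch of resolving where the file appears in the container, applying the documented default when `mount_path` is null or absent. The helper name `file_mount_path` is hypothetical.

```python
from typing import Any, Mapping


def file_mount_path(resource: Mapping[str, Any]) -> str:
    """Hypothetical helper: return the explicit or default mount path."""
    mount_path = resource.get("mount_path")
    if mount_path is not None:
        return mount_path
    # Documented default: /mnt/session/uploads/<file_id>
    return f"/mnt/session/uploads/{resource['file_id']}"
```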

### Beta Managed Agents GitHub Repository Resource Config

- `BetaManagedAgentsGitHubRepositoryResourceConfig object`

  A GitHub repository mounted into each session's container. The authorization token is write-only and never returned.

  - `type: "github_repository"`

  - `url: string`

    GitHub URL of the repository.

  - `checkout: optional BetaManagedAgentsBranchCheckout or BetaManagedAgentsCommitCheckout or null`

    Branch or commit to check out. Defaults to the repository's default branch.

    - `BetaManagedAgentsBranchCheckout object`

      - `type: "branch"`

      - `name: string`

        Branch name to check out.

        minLength: 1, maxLength: 255

    - `BetaManagedAgentsCommitCheckout object`

      - `type: "commit"`

      - `sha: string`

        Full commit SHA to check out.

        minLength: 7, maxLength: 64, pattern: ^[0-9a-fA-F]+$

  - `mount_path: optional string or null`

    Mount path in the container. Defaults to `/workspace/<repo-name>`.
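
A minimal sketch of building the two `checkout` variants while checking the documented length and pattern constraints on the client side. The helper names are hypothetical.

```python
import re


def branch_checkout(name: str) -> dict[str, str]:
    """Hypothetical helper: check out a branch (1 to 255 characters)."""
    if not 1 <= len(name) <= 255:
        raise ValueError("branch name must be 1 to 255 characters")
    return {"type": "branch", "name": name}


def commit_checkout(sha: str) -> dict[str, str]:
    """Hypothetical helper: check out a commit (7 to 64 hex characters)."""
    # Combines the documented length bounds and hexadecimal pattern.
    if not re.fullmatch(r"[0-9a-fA-F]{7,64}", sha):
        raise ValueError("sha must be 7 to 64 hexadecimal characters")
    return {"type": "commit", "sha": sha}
```

The length constraint admits strings as short as 7 characters, but the field description asks for the full commit SHA, so passing the full value is the safer choice.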

### Beta Managed Agents Manual Deployment Paused Reason

- `BetaManagedAgentsManualDeploymentPausedReason object`

  The caller invoked the pause endpoint on the deployment.

  - `type: "manual"`

### Beta Managed Agents MCP Egress Blocked Deployment Paused Reason Error Object

- `BetaManagedAgentsMCPEgressBlockedDeploymentPausedReasonErrorObject object`

  An MCP server host used by the deployment's agent is blocked by the environment's network policy.

  - `type: "mcp_egress_blocked_error"`

### Beta Managed Agents Memory Store Archived Deployment Paused Reason Error Object

- `BetaManagedAgentsMemoryStoreArchivedDeploymentPausedReasonErrorObject object`

  A memory store referenced by the deployment is archived.

  - `type: "memory_store_archived_error"`

### Beta Managed Agents Memory Store Resource Config

- `BetaManagedAgentsMemoryStoreResourceConfig object`

  A memory store attached to each session created from this deployment.

  - `type: "memory_store"`

  - `memory_store_id: string`

    The memory store ID (`memstore_...`). Must belong to the caller's organization and workspace.

  - `access: optional "read_write" or "read_only" or null`

    Access mode for the mounted store. Defaults to `read_write`. `read_only` mounts the store as a read-only filesystem.

    - `"read_write"`

    - `"read_only"`

  - `instructions: optional string or null`

    Per-attachment guidance for the agent on how to use this store. Rendered into the memory section of the system prompt. Maximum 4096 characters.
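
A minimal sketch of building this object with the documented constraints checked up front. The helper name and the ID `memstore_example` are hypothetical.

```python
from typing import Any, Optional


def memory_store_resource(
    memory_store_id: str,
    access: Optional[str] = None,
    instructions: Optional[str] = None,
) -> dict[str, Any]:
    """Hypothetical helper: build a memory_store resource object."""
    resource: dict[str, Any] = {
        "type": "memory_store",
        "memory_store_id": memory_store_id,
    }
    # Left out when unset so the documented default (read_write) applies.
    if access is not None:
        if access not in ("read_write", "read_only"):
            raise ValueError("access must be read_write or read_only")
        resource["access"] = access
    if instructions is not None:
        if len(instructions) > 4096:
            raise ValueError("instructions must be at most 4096 characters")
        resource["instructions"] = instructions
    return resource


# Illustrative values only; "memstore_example" is a placeholder ID.
store = memory_store_resource(
    "memstore_example",
    access="read_only",
    instructions="Consult this store for style guidelines.",
)
```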

### Beta Managed Agents Organization Disabled Deployment Paused Reason Error Object

- `BetaManagedAgentsOrganizationDisabledDeploymentPausedReasonErrorObject object`

  The deployment's organization is disabled.

  - `type: "organization_disabled_error"`

### Beta Managed Agents Schedule

- `BetaManagedAgentsSchedule object`

  A recurring schedule with computed runtime timestamps. Discriminated union; only `cron` is currently supported.

  - `type: "cron"`

  - `expression: string`

    5-field POSIX cron expression: minute hour day-of-month month day-of-week (e.g., "0 9 * * 1-5" for weekdays at 9am). Day-of-week is 0-7 where 0 and 7 both mean Sunday. Extended cron syntax - seconds or year fields, and the special characters L, W, #, and ? - is not supported, nor are predefined shortcuts (@daily).

    minLength: 1, maxLength: 256

  - `timezone: string`

    IANA timezone identifier (e.g., "America/Los_Angeles", "UTC").

    minLength: 1

  - `last_run_at: optional string or null`

    Time the most recent scheduled run actually started. Null until one completes; preserved after the deployment is archived. Manual runs do not update this.

    format: date-time

  - `upcoming_runs_at: optional array of string`

    Up to 5 timestamps of upcoming cron occurrences. Non-empty for active and paused deployments (for a paused deployment, it reflects what the schedule would do if unpaused); empty once the deployment is archived (`archived_at` set). Each occurrence is offset by a small per-schedule jitter, so a run starts at or shortly after its listed time.
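
A minimal sketch of reading the next listed occurrence from a schedule, assuming the `upcoming_runs_at` entries are RFC 3339 timestamps like `last_run_at`. The helper names are hypothetical.

```python
from datetime import datetime
from typing import Any, Mapping, Optional


def parse_timestamp(value: str) -> datetime:
    """Hypothetical helper. Assumption: value is an RFC 3339 timestamp."""
    # fromisoformat accepts a trailing "Z" only from Python 3.11 onward.
    return datetime.fromisoformat(value.replace("Z", "+00:00"))


def next_occurrence(
    schedule: Mapping[str, Any], now: datetime
) -> Optional[datetime]:
    """Hypothetical helper: earliest listed time after `now` (timezone-aware)."""
    listed = (parse_timestamp(ts) for ts in schedule.get("upcoming_runs_at") or [])
    # Returns None when nothing is listed, as for an archived deployment.
    return min((time for time in listed if time > now), default=None)
```

The result is a lower bound on the start time because of jitter, and a paused deployment still lists occurrences even though its autonomous triggers are suppressed.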

### Beta Managed Agents Schedule Params

- `BetaManagedAgentsScheduleParams object`

  A recurring schedule. Discriminated union; only `cron` is currently supported.

  - `type: "cron"`

  - `expression: string`

    5-field POSIX cron expression: minute hour day-of-month month day-of-week (e.g., "0 9 * * 1-5" for weekdays at 9am). Day-of-week is 0-7 where 0 and 7 both mean Sunday. Extended cron syntax - seconds or year fields, and the special characters L, W, #, and ? - is not supported, nor are predefined shortcuts (@daily).

    minLength: 1, maxLength: 256

  - `timezone: string`

    Required. IANA timezone identifier (e.g., "America/Los_Angeles", "UTC"). Validated against the IANA timezone database.

    minLength: 1
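
A minimal sketch of a client-side pre-check that catches the unsupported syntax listed above before a request is sent. It is not the server's validator. The helper name is hypothetical, and as an assumption it allows only digits and `* , - /` in each field, so it also rejects month and day names, which this reference does not address.

```python
import re

# Assumption: a conservative character set that excludes all letters,
# along with "#", "?", and "@".
_FIELD = re.compile(r"[0-9*,/-]+")


def cron_schedule(expression: str, timezone: str) -> dict[str, str]:
    """Hypothetical helper: build schedule params after basic checks."""
    if not 1 <= len(expression) <= 256:
        raise ValueError("expression must be 1 to 256 characters")
    fields = expression.split()
    # Rejects seconds or year fields and shortcuts such as @daily.
    if len(fields) != 5:
        raise ValueError("expression must have exactly 5 fields")
    if not all(_FIELD.fullmatch(field) for field in fields):
        raise ValueError("expression contains unsupported characters")
    # Only emptiness is checked here, not membership in the IANA database.
    if not timezone:
        raise ValueError("timezone is required")
    return {"type": "cron", "expression": expression, "timezone": timezone}


weekday_mornings = cron_schedule("0 9 * * 1-5", "America/Los_Angeles")
```

The sketch does not check numeric ranges, so an expression that passes it can still be invalid.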

### Beta Managed Agents Self Hosted Resources Unsupported Deployment Paused Reason Error Object

- `BetaManagedAgentsSelfHostedResourcesUnsupportedDeploymentPausedReasonErrorObject object`

  The deployment configures resources, but its environment is self-hosted and cannot mount them.

  - `type: "self_hosted_resources_unsupported_error"`

### Beta Managed Agents Session Resource Config

- `BetaManagedAgentsSessionResourceConfig = BetaManagedAgentsGitHubRepositoryResourceConfig or BetaManagedAgentsFileResourceConfig or BetaManagedAgentsMemoryStoreResourceConfig`

  A configured session resource. Echoes the input minus write-only credentials.

  - `BetaManagedAgentsGitHubRepositoryResourceConfig object`

    A GitHub repository mounted into each session's container. The authorization token is write-only and never returned.

    - `type: "github_repository"`

    - `url: string`

      GitHub URL of the repository.

    - `checkout: optional BetaManagedAgentsBranchCheckout or BetaManagedAgentsCommitCheckout or null`

      Branch or commit to check out. Defaults to the repository's default branch.

      - `BetaManagedAgentsBranchCheckout object`

        - `type: "branch"`

        - `name: string`

          Branch name to check out.

          minLength: 1, maxLength: 255

      - `BetaManagedAgentsCommitCheckout object`

        - `type: "commit"`

        - `sha: string`

          Full commit SHA to check out.

          minLength: 7, maxLength: 64, pattern: ^[0-9a-fA-F]+$

    - `mount_path: optional string or null`

      Mount path in the container. Defaults to `/workspace/<repo-name>`.

  - `BetaManagedAgentsFileResourceConfig object`

    A file mounted into each session's container.

    - `type: "file"`

    - `file_id: string`

      ID of a previously uploaded file.

    - `mount_path: optional string or null`

      Mount path in the container. Defaults to `/mnt/session/uploads/<file_id>`.

  - `BetaManagedAgentsMemoryStoreResourceConfig object`

    A memory store attached to each session created from this deployment.

    - `type: "memory_store"`

    - `memory_store_id: string`

      The memory store ID (`memstore_...`). Must belong to the caller's organization and workspace.

    - `access: optional "read_write" or "read_only" or null`

      Access mode for the mounted store. Defaults to `read_write`. `read_only` mounts the store as a read-only filesystem.

      - `"read_write"`

      - `"read_only"`

    - `instructions: optional string or null`

      Per-attachment guidance for the agent on how to use this store. Rendered into the memory section of the system prompt. Maximum 4096 characters.
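
The `type` field selects the variant of this union. The following is a minimal sketch that summarizes any variant with its documented defaults applied. The helper name and output format are hypothetical, and `<repo-name>` is taken from the `{repo}` part of the plain `https://github.com/{owner}/{repo}` URL.

```python
from typing import Any, Mapping
from urllib.parse import urlparse


def describe_resource(resource: Mapping[str, Any]) -> str:
    """Hypothetical helper: one-line summary of a session resource."""
    kind = resource["type"]
    if kind == "github_repository":
        # The URL has the form https://github.com/{owner}/{repo}.
        segment = urlparse(resource["url"]).path.rstrip("/").rsplit("/", 1)[-1]
        default = f"/workspace/{segment}"
        return f"repository at {resource.get('mount_path') or default}"
    if kind == "file":
        default = f"/mnt/session/uploads/{resource['file_id']}"
        return f"file at {resource.get('mount_path') or default}"
    if kind == "memory_store":
        access = resource.get("access") or "read_write"
        return f"memory store {resource['memory_store_id']} ({access})"
    raise ValueError(f"unrecognized resource type: {kind}")
```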

### Beta Managed Agents Session Resource Not Found Deployment Paused Reason Error Object

- `BetaManagedAgentsSessionResourceNotFoundDeploymentPausedReasonErrorObject object`

  A referenced resource no longer exists, and its kind was not reported.

  - `type: "session_resource_not_found_error"`

### Beta Managed Agents Skill Not Found Deployment Paused Reason Error Object

- `BetaManagedAgentsSkillNotFoundDeploymentPausedReasonErrorObject object`

  A skill referenced by the deployment's agent no longer exists.

  - `type: "skill_not_found_error"`

### Beta Managed Agents Unknown Deployment Paused Reason Error Object

- `BetaManagedAgentsUnknownDeploymentPausedReasonErrorObject object`

  An unrecognized error auto-paused the deployment. This fallback variant matches a run whose `error.type` is `unknown_error`.

  - `type: "unknown_error"`

### Beta Managed Agents Vault Archived Deployment Paused Reason Error Object

- `BetaManagedAgentsVaultArchivedDeploymentPausedReasonErrorObject object`

  A vault referenced by the deployment is archived.

  - `type: "vault_archived_error"`

### Beta Managed Agents Vault Not Found Deployment Paused Reason Error Object

- `BetaManagedAgentsVaultNotFoundDeploymentPausedReasonErrorObject object`

  A vault referenced by the deployment no longer exists.

  - `type: "vault_not_found_error"`

### Beta Managed Agents Workspace Archived Deployment Paused Reason Error Object

- `BetaManagedAgentsWorkspaceArchivedDeploymentPausedReasonErrorObject object`

  The deployment's workspace was archived.

  - `type: "workspace_archived_error"`