---
title: Detach Bundle
url: https://platform.claude.com/docs/en/api/beta/organization/claude_tag/bundles/targets/delete
---

# Detach Bundle

**DELETE** `/v1/organizations/claude_tag/bundles/{bundle_id}/targets/{target_id}`

Detach a Bundle from a Slack channel or a Slack workspace. Repeating the request for a Bundle Target that is already detached returns HTTP 404.

## Path parameters

- `bundle_id: string`

  The Bundle's identifier, starting with `capp_`.

- `target_id: string`

  The Bundle Target's identifier, starting with `btgt_`. Attach Bundle and List Bundle Targets return it. It is never the identifier of the channel or workspace.
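
Because `target_id` is easy to confuse with a Slack channel or workspace identifier, a client can check both prefixes before sending the request. This is a minimal sketch: `detach_url` is a hypothetical helper, and `capp_example` and `btgt_example` are placeholder identifiers.

```bash
# Hypothetical helper: print the detach URL after checking both ID prefixes.
# Usage: detach_url BUNDLE_ID TARGET_ID
detach_url() {
  case "$1" in
    capp_?*) ;;
    *) echo "bundle_id must start with capp_" >&2; return 1 ;;
  esac
  case "$2" in
    btgt_?*) ;;
    *) echo "target_id must start with btgt_" >&2; return 1 ;;
  esac
  printf 'https://api.anthropic.com/v1/organizations/claude_tag/bundles/%s/targets/%s\n' "$1" "$2"
}

# Placeholder identifiers, for illustration only.
detach_url capp_example btgt_example
```

The check only catches a wrong kind of identifier. It does not confirm that the Bundle or the Bundle Target exists.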

## Headers

- `"anthropic-version": optional string`

  The version of the Claude API you want to use.

  Read more about [versioning and our version history](https://platform.claude.com/docs/en/api/versioning?sdk=http).

- `"anthropic-beta": optional array of AnthropicBeta`

  This endpoint is in beta: although the header's type is marked optional, requests must send `experimental-claude-tag-2026-10-21` in it.

  - `string`

  - `"computer-use-2024-10-22"`

  - `"computer-use-2025-01-24"`

  - `"output-128k-2025-02-19"`

  - `"mcp-client-2025-04-04"`

  - `"mcp-client-2025-11-20"`

  - `"dev-full-thinking-2025-05-14"`

  - `"interleaved-thinking-2025-05-14"`

  - `"code-execution-2025-05-22"`

  - `"context-1m-2025-08-07"`

  - `"context-management-2025-06-27"`

  - `"model-context-window-exceeded-2025-08-26"`

  - `"fast-mode-2026-02-01"`

  - `"output-300k-2026-03-24"`

  - `"user-profiles-2026-03-24"`

  - `"user-profiles-2026-08-18"`

  - `"user-profiles-2026-09-04"`

  - `"advisor-tool-2026-03-01"`

  - `"managed-agents-2026-04-01"`

  - `"dreaming-2026-04-21"`

  - `"thinking-token-count-2026-05-13"`

  - `"server-side-fallback-2026-06-01"`

  - `"server-side-fallback-2026-07-01"`

  - `"fallback-credit-2026-06-01"`

  - `"fallback-credit-2026-07-01"`

  - `"agent-memory-2026-07-22"`

  - `"mid-conversation-tool-changes-2026-07-01"`

  - `"compact-2026-01-12"`

  - `"computer-use-2025-11-24"`

  - `"mcp-tunnels-2026-06-22"`

  - `"structured-outputs-2025-11-13"`

  - `"task-budgets-2026-03-13"`

  - `"thinking-display-updates-2026-08-18"`

  - `"mid-conversation-output-config-2026-07-01"`

  - `"thinking-binding-controls-2026-08-01"`

  - `"mid-conversation-system-clear-at-2026-08-21"`

  - `"compact-2026-09-04"`

  - `"inline-tools-2026-09-15"`

  - `"mcp-client-2026-09-15"`

  - `"ce-plugins-2026-09-01"`

  - `"spend-limit-reads-2026-09-26"`

  - `"telemetry-destinations-2026-08-11"`

  - `"webhooks-2026-10-07"`

  - `"admin-user-sign-out-2026-10-08"`

  - `"message-threads-2026-08-12"`

  - `"analytics-usage-cost-2026-08-24"`

  - `"experimental-claude-tag-2026-10-21"`

  - `"admin-ip-allowlist-2026-10-22"`

  - `"ce-claude-code-managed-settings-2026-10-06"`

  - `"ce-connectors-2026-09-16"`

  - `"ce-project-tags-2026-10-09"`

  - `"efs-2026-10-01"`

  - `"google-managed-data-controls-2026-09-01"`

  - `"mcp-client-2026-11-21"`

  - `"platform-efs-attestation-2026-11-05"`

  - `"resumption-2026-10-08"`

  - `"thinking-display-titles-2026-12-01"`

  - `"user-profiles-billing-2026-10-01"`
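
One way to make sure the required beta is always sent is to build the header in a single place. This is a minimal sketch: `beta_header` is a hypothetical helper, and it assumes the array is sent as a comma-separated list in one header.

```bash
# Hypothetical helper: print an anthropic-beta header that always includes
# the beta this endpoint requires, followed by any extra betas.
# Assumption: multiple values are joined with commas in a single header.
beta_header() {
  required='experimental-claude-tag-2026-10-21'
  value="$required"
  for beta in "$@"; do
    # Skip the required beta so it is not listed twice.
    if [ "$beta" != "$required" ]; then
      value="$value,$beta"
    fi
  done
  printf 'anthropic-beta: %s\n' "$value"
}

beta_header
# prints: anthropic-beta: experimental-claude-tag-2026-10-21
```

The output can be passed to curl as `-H "$(beta_header)"`.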

## Returns

- `BetaClaudeTagDeletedBundleTarget object`

  Confirms that a Bundle was detached.

  - `type: "bundle_target_deleted"`

  - `bundle_target_id: string`

    The identifier the Bundle Target had.

  - `id: string`

    **Deprecated**: Use `bundle_target_id` instead. It always has the same value as `id`.

    The identifier the Bundle Target had.
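
A client might confirm the detach by checking `type` and then reading `bundle_target_id` rather than the deprecated `id`. This is a minimal sketch: `json_field` and `detached_target_id` are hypothetical helpers, `btgt_example` is a placeholder, and the `sed` pattern assumes string values without escaped quotes.

```bash
# Hypothetical helper: print the string value of key $1 in JSON text $2.
# Assumption: the key appears once and its value has no escaped quotes.
json_field() {
  printf '%s\n' "$2" | sed -n "s/.*\"$1\"[[:space:]]*:[[:space:]]*\"\([^\"]*\)\".*/\1/p"
}

# Hypothetical helper: print bundle_target_id if the body confirms a detach.
detached_target_id() {
  [ "$(json_field type "$1")" = "bundle_target_deleted" ] || return 1
  json_field bundle_target_id "$1"
}

# Placeholder response body with the fields listed for this object.
response='{"id": "btgt_example", "bundle_target_id": "btgt_example", "type": "bundle_target_deleted"}'
detached_target_id "$response"
# prints: btgt_example
```

A real JSON parser such as `jq` is more robust than `sed` when it is available.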

## Errors

In addition to the codes listed below, any method can return the general [HTTP errors](https://platform.claude.com/docs/en/api/errors?sdk=http).

Each code below is the value of `error.details.error_code` in the response body.

- `api_key_scope_missing` (HTTP status 403)

  The API key lacks the scope the request needs: `read:claude_tag` for a read, `write:claude_tag` for a change such as a detach.

- `claude_tag_writes_not_enabled` (HTTP status 403)

  Changes through the Claude Tag API are not enabled for the organization.

- `compliance_configuration_restricted` (HTTP status 403)

  The organization's compliance configuration does not let Claude Tag store anything new.

- `organization_level_scoped_api_key_required` (HTTP status 403)

  The credential is not a scoped API key bound at the organization level.
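
All four codes share HTTP status 403, so a client has to read `error.details.error_code` to tell them apart. This is a minimal sketch: `explain_error` is a hypothetical helper, its messages paraphrase the descriptions above, and the sample body is trimmed to the one field the helper reads.

```bash
# Hypothetical helper: print a short hint for the error_code in an error body.
# Assumption: "error_code" appears once and its value has no escaped quotes.
explain_error() {
  code=$(printf '%s\n' "$1" | sed -n 's/.*"error_code"[[:space:]]*:[[:space:]]*"\([^"]*\)".*/\1/p')
  case "$code" in
    api_key_scope_missing)
      echo "API key lacks the required scope" ;;
    claude_tag_writes_not_enabled)
      echo "Claude Tag API changes are not enabled for the organization" ;;
    compliance_configuration_restricted)
      echo "blocked by the organization's compliance configuration" ;;
    organization_level_scoped_api_key_required)
      echo "use a scoped API key bound at the organization level" ;;
    *)
      # No code, or one not listed here: treat it as a general HTTP error.
      echo "unrecognized error" ;;
  esac
}

# Sample body, trimmed to the nested error_code field.
explain_error '{"error": {"details": {"error_code": "api_key_scope_missing"}}}'
# prints: API key lacks the required scope
```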

## Example

```bash
curl "https://api.anthropic.com/v1/organizations/claude_tag/bundles/$BUNDLE_ID/targets/$TARGET_ID" \
    -X DELETE \
    -H 'anthropic-version: 2026-10-21' \
    -H 'anthropic-beta: experimental-claude-tag-2026-10-21' \
    -H "Authorization: Bearer $ANTHROPIC_API_KEY"
```

### Response (200)

```json
{
  "id": "id",
  "bundle_target_id": "bundle_target_id",
  "type": "bundle_target_deleted"
}
```
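
Since a repeated detach returns 404, a script that may run more than once can branch on the status code instead of failing. This is a minimal sketch: `detach_bundle` is a hypothetical wrapper around the request above, and treating 404 as success is an assumption about what the caller wants.

```bash
# Hypothetical wrapper: detach a Bundle and report the outcome by status code.
# Usage: detach_bundle BUNDLE_ID TARGET_ID
detach_bundle() {
  # Discard the body and capture only the HTTP status code.
  code=$(curl -sS -o /dev/null -w '%{http_code}' \
    "https://api.anthropic.com/v1/organizations/claude_tag/bundles/$1/targets/$2" \
    -X DELETE \
    -H 'anthropic-version: 2026-10-21' \
    -H 'anthropic-beta: experimental-claude-tag-2026-10-21' \
    -H "Authorization: Bearer $ANTHROPIC_API_KEY") || return 1

  case "$code" in
    200) echo "detached" ;;
    # Assumption: the caller is satisfied when nothing is left to detach.
    404) echo "not attached" ;;
    *) echo "detach failed with HTTP $code" >&2; return 1 ;;
  esac
}
```

Call it as `detach_bundle "$BUNDLE_ID" "$TARGET_ID"`. A 404 may also come from a mistyped identifier, so a stricter caller might treat it as success only when retrying a detach it already sent.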