---
title: Disable API Key
url: https://platform.claude.com/docs/en/api/beta/organization/api_keys/disable
---

# Disable API Key

**POST** `/v1/organizations/api_keys/{api_key_id}/disable`

Turn off an API key until it is enabled again.

The key's `status` becomes `inactive`, and requests that use the key are refused.

## Path parameters

- `api_key_id: string`

  ID of the API key.

## Headers

- `"anthropic-version": optional string`

  The version of the Claude API you want to use.

  Read more about [versioning and our version history](https://platform.claude.com/docs/en/api/versioning?sdk=http).

## Returns

- `BetaAPIKey object`

  - `type: "api_key"`

    Object type.

    For API keys, this is always `"api_key"`.

    default: api_key

  - `id: string`

    ID of the API key.

  - `created_at: string`

    RFC 3339 datetime string indicating when the API key was created.

    format: date-time

  - `created_by: BetaAPIKeyCreatedBy or null`

    The ID and type of the actor that created the API key, or `null` when the
    creator is not recorded (legacy, workload-identity-federated, or
    system-created keys).

    - `type: "service_account" or "user"`

      Type of the actor that created the object.

      - `"service_account"`

      - `"user"`

    - `id: string`

      ID of the actor that created the object.

  - `expires_at: string or null`

    RFC 3339 datetime string indicating when the API key expires, or `null` if it never expires.

    format: date-time

  - `key_type: BetaAPIKeyType`

    Type of the API key.

    - `"user"` or `"service_account"`: acts as the user or service account in `principal`.
    - `"legacy_workspace"`: has a Workspace and no `principal`.
    - `"legacy_admin"`: an Admin API key, which has no Workspace and no `principal`.

    No type will ever carry extra data of its own, because `principal` and `scope` already hold those details.

    - `"legacy_admin"`

    - `"legacy_workspace"`

    - `"service_account"`

    - `"user"`

  - `name: string`

    Name of the API key.

  - `partial_key_hint: string or null`

    Partially redacted hint for the API key.

  - `principal: BetaAPIKeyUserActor or BetaAPIKeyServiceAccountActor or null`

    The principal the API key acts as (a User or a Service Account), or `null` if the API key is not bound to a principal.

    - `BetaAPIKeyUserActor object`

      - `type: "user_actor"`

        Principal type. Always `"user_actor"` for a User.

        default: user_actor

      - `user_id: string`

        ID of the User the API key acts as.

    - `BetaAPIKeyServiceAccountActor object`

      - `type: "service_account_actor"`

        Principal type. Always `"service_account_actor"` for a Service Account.

        default: service_account_actor

      - `service_account_id: string`

        ID of the Service Account the API key acts as.

  - `scope: BetaAPIKeyOrganizationScope or BetaAPIKeyWorkspaceScope`

    Where the API key belongs:

    - Its Workspace (`{"type": "workspace", "workspace_id": "wrkspc_..."}`), with the Workspace's real ID even when it is the organization's default Workspace.
    - The organization (`{"type": "organization"}`), for an Admin API key or a principal-bound API key that has no Workspace.

    - `BetaAPIKeyOrganizationScope object`

      - `type: "organization"`

        Scope type. Always `"organization"`: the API key has no Workspace. Only a principal-bound API key or an Admin API key can have this scope.

        default: organization

    - `BetaAPIKeyWorkspaceScope object`

      - `type: "workspace"`

        Scope type. Always `"workspace"`: the API key belongs to one Workspace.

        default: workspace

      - `workspace_id: string`

        ID of the Workspace the API key belongs to, including when it is the organization's default Workspace.

  - `status: "active" or "archived" or "expired" or "inactive"`

    Status of the API key.

    - `"active"`

    - `"archived"`

    - `"expired"`

    - `"inactive"`
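
Both `principal` and `scope` vary in shape, so a script that reports on a key has to handle each variant. Here is a minimal sketch, assuming the response is available as a string. The helpers `json_string` and `describe_key` are hypothetical names, and the `sed` lookup assumes each field name it reads appears at most once in the object.

```bash
# Hypothetical helper: print the string value of field $1 from JSON on stdin.
# Prints nothing when the field is absent or not a string.
# Assumption: the field name appears at most once in the object.
json_string() {
  sed -n 's/.*"'"$1"'"[[:space:]]*:[[:space:]]*"\([^"]*\)".*/\1/p'
}

# Hypothetical helper: summarize who the key acts as and where it belongs.
describe_key() {
  key_json=$1

  # A principal has user_id or service_account_id; a null principal has neither.
  actor=$(printf '%s\n' "$key_json" | json_string user_id)
  [ -n "$actor" ] || actor=$(printf '%s\n' "$key_json" | json_string service_account_id)

  # Only a workspace scope has workspace_id.
  workspace=$(printf '%s\n' "$key_json" | json_string workspace_id)

  echo "principal=${actor:-none} scope=${workspace:-organization}"
}

# Abbreviated sample of an Admin API key: no principal and no Workspace.
describe_key '{"key_type": "legacy_admin", "principal": null, "scope": {"type": "organization"}}'
# principal=none scope=organization
```

The `sed` lookup keeps the sketch free of extra dependencies; a real JSON parser such as `jq` is likely the safer choice in production scripts.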

## Errors

Any method can also return the general [HTTP errors](https://platform.claude.com/docs/en/api/errors?sdk=http).

Each code below is the value of `error.details.error_code` in the response body.

- `api_key_requester_unconfirmed` (HTTP status 403)

  The API could not confirm that this request came from your organization, so it refused a change to an API key.

  - If you were updating an API key, the key did not change.
  - If you were archiving a service account, it is archived, but some of its API keys are not.
  - If you were removing a user, they are still a member, but they may be signed out and some of their API keys may be turned off.

  It is safe to send the same request again. If the error continues, contact Anthropic support and give them the `request_id` from this response.

- `sandbox_egress_restricted` (HTTP status 403)

  The request came from a Claude sandbox with restricted network access, and such sandboxes are not allowed to make this request. Send it from outside the sandbox, or from a sandbox with unrestricted network access.
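
Both codes use HTTP status 403, but only `api_key_requester_unconfirmed` is described as safe to resend, so a client needs to look at the error code and not just the status. A minimal sketch of that logic, where the function name `disable_key_with_retry`, the limit of three attempts, and the growing delay are assumptions rather than documented recommendations:

```bash
# Hypothetical helper: disable key $1, resending only when the API reports
# api_key_requester_unconfirmed. Expects ANTHROPIC_API_KEY to be set.
disable_key_with_retry() {
  key_id=$1
  attempt=1
  max_attempts=3  # Assumption: arbitrary retry limit.

  while :; do
    # Append the HTTP status code on its own line after the response body.
    response=$(curl -sS -w '\n%{http_code}' \
      "https://api.anthropic.com/v1/organizations/api_keys/$key_id/disable" \
      -X POST \
      -H 'Content-Length: 0' \
      -H 'anthropic-version: 2026-10-21' \
      -H "Authorization: Bearer $ANTHROPIC_API_KEY") || return 1

    http_status=$(printf '%s\n' "$response" | tail -n 1)
    body=$(printf '%s\n' "$response" | sed '$d')

    if [ "$http_status" = 200 ]; then
      printf '%s\n' "$body"
      return 0
    fi

    # Substring match as a stand-in for reading error.details.error_code.
    case "$body" in
      *'"api_key_requester_unconfirmed"'*)
        if [ "$attempt" -lt "$max_attempts" ]; then
          sleep "$attempt"  # Assumption: wait 1s, then 2s.
          attempt=$((attempt + 1))
          continue
        fi
        ;;
    esac

    # Other errors, or retries exhausted: print the error body and fail.
    printf '%s\n' "$body" >&2
    return 1
  done
}
```

Call it as `disable_key_with_retry "$API_KEY_ID"`. A `sandbox_egress_restricted` error fails on the first attempt, because resending from the same sandbox would not change the result.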

## Example

```bash
# API_KEY_ID is the key to disable; ANTHROPIC_API_KEY authorizes the request.
curl "https://api.anthropic.com/v1/organizations/api_keys/$API_KEY_ID/disable" \
    -X POST \
    -H 'Content-Length: 0' \
    -H 'anthropic-version: 2026-10-21' \
    -H "Authorization: Bearer $ANTHROPIC_API_KEY"
```

### Response (200)

```json
{
  "id": "apikey_01BcDeFgHjKmNpQrStUvWxYz",
  "created_at": "2024-10-30T23:58:27.427722Z",
  "created_by": {
    "id": "user_01WxYzAbCdEfGhJkMnPqRsTu",
    "type": "user"
  },
  "expires_at": "2024-10-30T23:58:27.427722Z",
  "key_type": "user",
  "name": "Developer Key",
  "partial_key_hint": "sk-ant-api03-R2D...igAA",
  "principal": {
    "type": "user_actor",
    "user_id": "user_01WxYzAbCdEfGhJkMnPqRsTu"
  },
  "scope": {
    "type": "workspace",
    "workspace_id": "wrkspc_01AbCdEfGhJkLmNpQrStUvWx"
  },
  "status": "active",
  "type": "api_key"
}
```
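
Because disabling a key sets its `status` to `inactive`, a script can check that field instead of relying on the HTTP status alone. A minimal sketch that disables the key and then retrieves it to read its `status`; `disable_and_confirm` is a hypothetical name.

```bash
# Hypothetical helper: disable key $1, then retrieve it and check its status.
# Expects ANTHROPIC_API_KEY to be set.
disable_and_confirm() {
  key_id=$1

  # -f makes curl exit with a non-zero code on HTTP errors such as 403.
  curl -fsS -o /dev/null \
    "https://api.anthropic.com/v1/organizations/api_keys/$key_id/disable" \
    -X POST \
    -H 'Content-Length: 0' \
    -H 'anthropic-version: 2026-10-21' \
    -H "Authorization: Bearer $ANTHROPIC_API_KEY" || return 1

  # Retrieve the key to read its status.
  body=$(curl -fsS \
    "https://api.anthropic.com/v1/organizations/api_keys/$key_id" \
    -H 'anthropic-version: 2026-10-21' \
    -H "Authorization: Bearer $ANTHROPIC_API_KEY") || return 1

  if printf '%s\n' "$body" | grep -Eq '"status"[[:space:]]*:[[:space:]]*"inactive"'; then
    echo "disabled: $key_id"
  else
    echo "unexpected status for $key_id" >&2
    return 1
  fi
}
```

Call it as `disable_and_confirm "$API_KEY_ID"`; the exit code is zero only when the retrieved `status` is `inactive`.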