---
title: Domains
url: https://platform.claude.com/docs/en/api/beta/organization/claude_tag/bundles/domains
---

# Domains

## List Bundle Domains

**GET** `/v1/organizations/claude_tag/bundles/{bundle_id}/domains`

List the hosts that a Bundle allows or blocks, newest first by `created_at`.

### Path parameters

- `bundle_id: string`

  The Bundle's identifier, starting with `capp_`.

### Query parameters

- `limit: optional number`

  Number of items to return per page, between 1 and 100. Defaults to 20.

  format: int32, maximum: 100

- `page: optional string`

  Opaque cursor from a previous response's `next_page`.

### Headers

- `"anthropic-version": optional string`

  The version of the Claude API you want to use.

  Read more about versioning and our version history [here](https://platform.claude.com/docs/en/api/versioning?sdk=http).

- `"anthropic-beta": optional array of AnthropicBeta`

  This endpoint is in beta: requests must send `experimental-claude-tag-2026-10-21` in this header.

  - `string`

  - `"computer-use-2024-10-22"`

  - `"computer-use-2025-01-24"`

  - `"output-128k-2025-02-19"`

  - `"mcp-client-2025-04-04"`

  - `"mcp-client-2025-11-20"`

  - `"dev-full-thinking-2025-05-14"`

  - `"interleaved-thinking-2025-05-14"`

  - `"code-execution-2025-05-22"`

  - `"context-1m-2025-08-07"`

  - `"context-management-2025-06-27"`

  - `"model-context-window-exceeded-2025-08-26"`

  - `"fast-mode-2026-02-01"`

  - `"output-300k-2026-03-24"`

  - `"user-profiles-2026-03-24"`

  - `"user-profiles-2026-08-18"`

  - `"user-profiles-2026-09-04"`

  - `"advisor-tool-2026-03-01"`

  - `"managed-agents-2026-04-01"`

  - `"dreaming-2026-04-21"`

  - `"thinking-token-count-2026-05-13"`

  - `"server-side-fallback-2026-06-01"`

  - `"server-side-fallback-2026-07-01"`

  - `"fallback-credit-2026-06-01"`

  - `"fallback-credit-2026-07-01"`

  - `"agent-memory-2026-07-22"`

  - `"mid-conversation-tool-changes-2026-07-01"`

  - `"compact-2026-01-12"`

  - `"computer-use-2025-11-24"`

  - `"mcp-tunnels-2026-06-22"`

  - `"structured-outputs-2025-11-13"`

  - `"task-budgets-2026-03-13"`

  - `"thinking-display-updates-2026-08-18"`

  - `"mid-conversation-output-config-2026-07-01"`

  - `"thinking-binding-controls-2026-08-01"`

  - `"mid-conversation-system-clear-at-2026-08-21"`

  - `"compact-2026-09-04"`

  - `"inline-tools-2026-09-15"`

  - `"mcp-client-2026-09-15"`

  - `"ce-plugins-2026-09-01"`

  - `"spend-limit-reads-2026-09-26"`

  - `"telemetry-destinations-2026-08-11"`

  - `"webhooks-2026-10-07"`

  - `"admin-user-sign-out-2026-10-08"`

  - `"message-threads-2026-08-12"`

  - `"analytics-usage-cost-2026-08-24"`

  - `"experimental-claude-tag-2026-10-21"`

  - `"admin-ip-allowlist-2026-10-22"`

  - `"ce-claude-code-managed-settings-2026-10-06"`

  - `"ce-connectors-2026-09-16"`

  - `"ce-project-tags-2026-10-09"`

  - `"efs-2026-10-01"`

  - `"google-managed-data-controls-2026-09-01"`

  - `"mcp-client-2026-11-21"`

  - `"platform-efs-attestation-2026-11-05"`

  - `"resumption-2026-10-08"`

  - `"thinking-display-titles-2026-12-01"`

  - `"user-profiles-billing-2026-10-01"`

### Returns

- `data: array of BetaClaudeTagBundleDomain`

  Bundle Domains on this page, newest first.

  - `type: "bundle_domain"`

  - `id: string`

    The Bundle Domain's identifier. Starts with `apr_`.

  - `action: BetaClaudeTagBundleDomainAction`

    What happens to the requests that `match` covers.

    - `BetaClaudeTagBundleDomainAllow object`

      Let the requests through.

      - `type: "allow"`

    - `BetaClaudeTagBundleDomainBlock object`

      Refuse the requests.

      - `type: "block"`

  - `bundle_id: string`

    The Bundle's identifier. Starts with `capp_`.

  - `created_at: string`

    Time the Bundle Domain was created.

    format: date-time

  - `match: BetaClaudeTagBundleDomainMatch`

    The requests the Bundle Domain covers.

    - `condition: string or null`

      A CEL expression that the requests must also satisfy. Null when there is none. This API cannot set it.

    - `hosts: array of string`

      The hosts. An entry is a hostname, or `*.` followed by a domain, which covers the hosts under that domain and not the domain itself. `["*"]` covers every host. Never empty.

    - `methods: array of BetaClaudeTagBundleDomainMethod or null`

      The HTTP methods. Null covers every method.

      - `"GET"`

      - `"HEAD"`

      - `"POST"`

      - `"PUT"`

      - `"PATCH"`

      - `"DELETE"`

      - `"OPTIONS"`

    - `path_patterns: array of string or null`

      RE2 regular expressions for the paths. Null covers every path.

    - `ports: array of number or null`

      The ports. Null covers every port.

  - `read_only: boolean`

    True when this API cannot update or delete the Bundle Domain.

  - `updated_at: string`

    Time of the last change to the Bundle Domain.

    format: date-time

- `next_page: string or null`

  Cursor for the next page. Null on the last page.

### Errors

Any method can also return the general [HTTP errors](https://platform.claude.com/docs/en/api/errors?sdk=http).

Each code below is the value of `error.details.error_code` in the response body.

- `api_key_scope_missing` (HTTP status 403)

  The API key lacks the scope the request needs: `read:claude_tag` for a read, `write:claude_tag` for a change.

- `claude_tag_writes_not_enabled` (HTTP status 403)

  Changes through the Claude Tag API are not enabled for the organization.

- `compliance_configuration_restricted` (HTTP status 403)

  The organization's compliance configuration does not let Claude Tag store anything new.

- `organization_level_scoped_api_key_required` (HTTP status 403)

  The credential is not a scoped API key that is bound at the organization level.
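
A minimal sketch of reading the code from an error response and branching on it. The helper names `error_code` and `error_hint` are hypothetical, and the sample body shows only the `error.details.error_code` path; a real error body may hold more fields. The `sed` extraction stands in for a JSON parser and assumes the code has no escaped quotes.

```bash
# Hypothetical helper: print error.details.error_code from a JSON body on stdin.
# Assumption: the key "error_code" appears once and its value has no escaped quotes.
error_code() {
  tr -d '\n' | sed -n 's/.*"error_code"[[:space:]]*:[[:space:]]*"\([^"]*\)".*/\1/p'
}

# Hypothetical helper: turn a code into a short hint.
error_hint() {
  case "$1" in
    api_key_scope_missing) echo "use a key with the needed scope" ;;
    organization_level_scoped_api_key_required) echo "use an organization-level scoped key" ;;
    "") echo "no error_code in the body" ;;
    *) echo "unhandled code: $1" ;;
  esac
}

# Assumption: a trimmed sample body with only the documented path.
body='{"error": {"details": {"error_code": "api_key_scope_missing"}}}'
error_hint "$(printf '%s' "$body" | error_code)"   # use a key with the needed scope
```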

### Example

```bash
curl https://api.anthropic.com/v1/organizations/claude_tag/bundles/$BUNDLE_ID/domains \
    -H 'anthropic-version: 2026-10-21' \
    -H 'anthropic-beta: experimental-claude-tag-2026-10-21' \
    -H "Authorization: Bearer $ANTHROPIC_API_KEY"
```

#### Response (200)

```json
{
  "data": [
    {
      "id": "apr_01SvpyRQK3nN6eH9uhRA7n1q",
      "action": {
        "type": "allow"
      },
      "bundle_id": "capp_011CZkZjLP1cWxj5EtMmdgbq",
      "created_at": "2026-12-01T17:00:00Z",
      "match": {
        "condition": null,
        "hosts": [
          "example.com"
        ],
        "methods": [
          "GET",
          "HEAD",
          "OPTIONS"
        ],
        "path_patterns": [
          "^/docs(/|$)"
        ],
        "ports": [
          443
        ]
      },
      "read_only": false,
      "type": "bundle_domain",
      "updated_at": "2026-12-01T17:00:00Z"
    }
  ],
  "next_page": "next_page"
}
```
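
One way to read every page is to pass each `next_page` back as `page` until it is null. This is a minimal sketch: `list_all_domains` is a hypothetical helper, and the `sed` extraction stands in for a JSON parser, assuming the cursor has no escaped quotes.

```bash
# Hypothetical helper: print every page of a Bundle's domains as raw JSON.
list_all_domains() {
  local bundle_id="$1" page="" body
  while :; do
    # -G moves the --data-urlencode values into the query string.
    # `page` is sent only once a cursor is known.
    body=$(curl -fsS -G \
      "https://api.anthropic.com/v1/organizations/claude_tag/bundles/$bundle_id/domains" \
      --data-urlencode "limit=100" \
      ${page:+--data-urlencode "page=$page"} \
      -H 'anthropic-version: 2026-10-21' \
      -H 'anthropic-beta: experimental-claude-tag-2026-10-21' \
      -H "Authorization: Bearer $ANTHROPIC_API_KEY") || return 1
    printf '%s\n' "$body"
    # Assumption: the cursor has no escaped quotes. A null cursor yields an empty string.
    page=$(printf '%s' "$body" | tr -d '\n' |
      sed -n 's/.*"next_page"[[:space:]]*:[[:space:]]*"\([^"]*\)".*/\1/p')
    [ -n "$page" ] || break
  done
}
```

Call it as `list_all_domains "$BUNDLE_ID"`. The cursor is opaque, so the sketch URL-encodes it and never inspects it.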

## Create Bundle Domain

**POST** `/v1/organizations/claude_tag/bundles/{bundle_id}/domains`

Allow or block requests in the sessions that can use a Bundle. In an Anthropic-hosted environment, the rule does not apply to Claude's fetch tool or to API requests and Git operations on GitHub. A Bundle attached closer to the channel can override a block.

Allowing a named host covers only `GET`, `HEAD`, and `OPTIONS` by default, and it stops other methods that only the environment allowed.

You can send the request again after a timeout or a 5xx response: the retry returns 409 if the Bundle Domain was already stored.
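
The retry behavior could be used as in this minimal sketch. The helper name `create_domain`, the three attempts, the 30-second timeout, and the growing delay are all assumptions, not API requirements.

```bash
# Hypothetical helper: create a Bundle Domain, retrying on a timeout or a 5xx.
create_domain() {
  local bundle_id="$1" payload="$2" attempt=1 http_status
  # Assumption: three attempts and a 30-second timeout are illustrative values.
  while [ "$attempt" -le 3 ]; do
    # A curl failure, such as a timeout, is recorded as 000.
    http_status=$(curl -sS -o /dev/null -w '%{http_code}' --max-time 30 \
      "https://api.anthropic.com/v1/organizations/claude_tag/bundles/$bundle_id/domains" \
      -H 'Content-Type: application/json' \
      -H 'anthropic-version: 2026-10-21' \
      -H 'anthropic-beta: experimental-claude-tag-2026-10-21' \
      -H "Authorization: Bearer $ANTHROPIC_API_KEY" \
      -d "$payload") || http_status=000
    case "$http_status" in
      200) echo "created"; return 0 ;;
      409) echo "already stored"; return 0 ;;
      000|5??) if [ "$attempt" -lt 3 ]; then sleep "$attempt"; fi ;;
      *) echo "failed: HTTP $http_status" >&2; return 1 ;;
    esac
    attempt=$((attempt + 1))
  done
  echo "failed: no attempts left" >&2
  return 1
}
```

Treating 409 as success fits here because the caller only needs a rule with this `match` and `action` to exist.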

### Path parameters

- `bundle_id: string`

  The Bundle's identifier, starting with `capp_`.

### Headers

- `"anthropic-version": optional string`

  The version of the Claude API you want to use.

  Read more about versioning and our version history [here](https://platform.claude.com/docs/en/api/versioning?sdk=http).

- `"anthropic-beta": optional array of AnthropicBeta`

  This endpoint is in beta: requests must send `experimental-claude-tag-2026-10-21` in this header.

  - `string`

  - `"computer-use-2024-10-22"`

  - `"computer-use-2025-01-24"`

  - `"output-128k-2025-02-19"`

  - `"mcp-client-2025-04-04"`

  - `"mcp-client-2025-11-20"`

  - `"dev-full-thinking-2025-05-14"`

  - `"interleaved-thinking-2025-05-14"`

  - `"code-execution-2025-05-22"`

  - `"context-1m-2025-08-07"`

  - `"context-management-2025-06-27"`

  - `"model-context-window-exceeded-2025-08-26"`

  - `"fast-mode-2026-02-01"`

  - `"output-300k-2026-03-24"`

  - `"user-profiles-2026-03-24"`

  - `"user-profiles-2026-08-18"`

  - `"user-profiles-2026-09-04"`

  - `"advisor-tool-2026-03-01"`

  - `"managed-agents-2026-04-01"`

  - `"dreaming-2026-04-21"`

  - `"thinking-token-count-2026-05-13"`

  - `"server-side-fallback-2026-06-01"`

  - `"server-side-fallback-2026-07-01"`

  - `"fallback-credit-2026-06-01"`

  - `"fallback-credit-2026-07-01"`

  - `"agent-memory-2026-07-22"`

  - `"mid-conversation-tool-changes-2026-07-01"`

  - `"compact-2026-01-12"`

  - `"computer-use-2025-11-24"`

  - `"mcp-tunnels-2026-06-22"`

  - `"structured-outputs-2025-11-13"`

  - `"task-budgets-2026-03-13"`

  - `"thinking-display-updates-2026-08-18"`

  - `"mid-conversation-output-config-2026-07-01"`

  - `"thinking-binding-controls-2026-08-01"`

  - `"mid-conversation-system-clear-at-2026-08-21"`

  - `"compact-2026-09-04"`

  - `"inline-tools-2026-09-15"`

  - `"mcp-client-2026-09-15"`

  - `"ce-plugins-2026-09-01"`

  - `"spend-limit-reads-2026-09-26"`

  - `"telemetry-destinations-2026-08-11"`

  - `"webhooks-2026-10-07"`

  - `"admin-user-sign-out-2026-10-08"`

  - `"message-threads-2026-08-12"`

  - `"analytics-usage-cost-2026-08-24"`

  - `"experimental-claude-tag-2026-10-21"`

  - `"admin-ip-allowlist-2026-10-22"`

  - `"ce-claude-code-managed-settings-2026-10-06"`

  - `"ce-connectors-2026-09-16"`

  - `"ce-project-tags-2026-10-09"`

  - `"efs-2026-10-01"`

  - `"google-managed-data-controls-2026-09-01"`

  - `"mcp-client-2026-11-21"`

  - `"platform-efs-attestation-2026-11-05"`

  - `"resumption-2026-10-08"`

  - `"thinking-display-titles-2026-12-01"`

  - `"user-profiles-billing-2026-10-01"`

### Body parameters

- `action: BetaClaudeTagBundleDomainAction`

  What happens to the requests that `match` covers.

  - `BetaClaudeTagBundleDomainAllow object`

    Let the requests through.

    - `type: "allow"`

  - `BetaClaudeTagBundleDomainBlock object`

    Refuse the requests.

    - `type: "block"`

- `match: BetaClaudeTagBundleDomainMatchParam`

  The requests to cover.

  - `hosts: array of string`

    The hosts. An entry is a hostname, or `*.` followed by a domain. `*.example.com` does not cover `example.com` itself. To allow every host, send `["*"]`. You cannot use `*` in a block or with other hosts.

  - `methods: optional array of BetaClaudeTagBundleDomainMethod or null`

    The HTTP methods. Null covers every method, including `POST` and `DELETE`. Defaults to `GET`, `HEAD`, and `OPTIONS` for an allow and to every method for a block.

    - `"GET"`

    - `"HEAD"`

    - `"POST"`

    - `"PUT"`

    - `"PATCH"`

    - `"DELETE"`

    - `"OPTIONS"`

  - `path_patterns: optional array of string or null`

    RE2 regular expressions for the paths. A pattern can match anywhere in the path. Null, the default, covers every path.

  - `ports: optional array of number or null`

    The port numbers. Defaults to `[443]` for an allow and to null (every port) for a block. It cannot be null for an allow.
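
The `hosts` and `path_patterns` rules above can be approximated locally to sanity-check a rule before sending it. This is a rough sketch, not the server's matcher: both helpers are hypothetical, and `grep -E` (POSIX extended regular expressions) stands in for RE2.

```bash
# Hypothetical helper: does the host entry $1 cover the host $2?
# `*.` covers the hosts under the domain and not the domain itself.
host_matches() {
  local suffix
  case "$1" in
    '*') return 0 ;;
    '*.'*)
      suffix=${1#?}   # drop the leading `*`, keeping the dot
      case "$2" in ?*"$suffix") return 0 ;; esac
      return 1 ;;
    *) [ "$1" = "$2" ] ;;
  esac
}

# Hypothetical helper: does the pattern $1 match anywhere in the path $2?
# grep -E stands in for RE2; the two syntaxes are not identical.
path_matches() {
  printf '%s\n' "$2" | grep -Eq -- "$1"
}

host_matches '*.example.com' api.example.com && echo yes || echo no   # yes
host_matches '*.example.com' example.com && echo yes || echo no       # no
path_matches '/docs' /v1/docs/intro && echo yes || echo no            # yes
path_matches '^/docs(/|$)' /v1/docs/intro && echo yes || echo no      # no
path_matches '^/docs(/|$)' /docs-old && echo yes || echo no           # no
```

Because a pattern can match anywhere in the path, anchoring it with `^` keeps an allow from covering more paths than intended.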

### Returns

- `BetaClaudeTagBundleDomain object`

  A network rule of a Bundle. It allows or blocks requests in the sessions that can use the Bundle.

  - `type: "bundle_domain"`

  - `id: string`

    The Bundle Domain's identifier. Starts with `apr_`.

  - `action: BetaClaudeTagBundleDomainAction`

    What happens to the requests that `match` covers.

    - `BetaClaudeTagBundleDomainAllow object`

      Let the requests through.

      - `type: "allow"`

    - `BetaClaudeTagBundleDomainBlock object`

      Refuse the requests.

      - `type: "block"`

  - `bundle_id: string`

    The Bundle's identifier. Starts with `capp_`.

  - `created_at: string`

    Time the Bundle Domain was created.

    format: date-time

  - `match: BetaClaudeTagBundleDomainMatch`

    The requests the Bundle Domain covers.

    - `condition: string or null`

      A CEL expression that the requests must also satisfy. Null when there is none. This API cannot set it.

    - `hosts: array of string`

      The hosts. An entry is a hostname, or `*.` followed by a domain, which covers the hosts under that domain and not the domain itself. `["*"]` covers every host. Never empty.

    - `methods: array of BetaClaudeTagBundleDomainMethod or null`

      The HTTP methods. Null covers every method.

      - `"GET"`

      - `"HEAD"`

      - `"POST"`

      - `"PUT"`

      - `"PATCH"`

      - `"DELETE"`

      - `"OPTIONS"`

    - `path_patterns: array of string or null`

      RE2 regular expressions for the paths. Null covers every path.

    - `ports: array of number or null`

      The ports. Null covers every port.

  - `read_only: boolean`

    True when this API cannot update or delete the Bundle Domain.

  - `updated_at: string`

    Time of the last change to the Bundle Domain.

    format: date-time

### Errors

Any method can also return the general [HTTP errors](https://platform.claude.com/docs/en/api/errors?sdk=http).

Each code below is the value of `error.details.error_code` in the response body.

- `bundle_attachment_not_supported` (HTTP status 400)

  The Bundle has an attachment this API does not support editing, so the Bundle can be changed only in claude.ai.

- `bundle_on_call` (HTTP status 400)

  This Bundle is managed in claude.ai and can't be changed through the API.

- `cmek_not_ruled_out` (HTTP status 400)

  The request is not supported for an organization that may use customer-managed encryption keys.

- `cmek_operation_unsupported` (HTTP status 400)

  The request is not supported for an organization that uses customer-managed encryption keys.

- `credential_host_restricted` (HTTP status 400)

  The organization has a network rule that blocks requests to a host in the request or requires approval for them.

- `domain_limit_exceeded` (HTTP status 400)

  The Bundle already holds the maximum number of Bundle Domains. Only a create request returns this code.

- `api_key_scope_missing` (HTTP status 403)

  The API key lacks the scope the request needs: `read:claude_tag` for a read, `write:claude_tag` for a change.

- `claude_tag_writes_not_enabled` (HTTP status 403)

  Changes through the Claude Tag API are not enabled for the organization.

- `compliance_configuration_restricted` (HTTP status 403)

  The organization's compliance configuration does not let Claude Tag store anything new.

- `organization_level_scoped_api_key_required` (HTTP status 403)

  The credential is not a scoped API key that is bound at the organization level.

- `remote_sessions_not_enabled` (HTTP status 403)

  Remote sessions are not enabled for the organization.

- `domain_already_exists` (HTTP status 409)

  Another Bundle Domain of the Bundle has the same `match` and `action`.

### Example

```bash
curl https://api.anthropic.com/v1/organizations/claude_tag/bundles/$BUNDLE_ID/domains \
    -H 'Content-Type: application/json' \
    -H 'anthropic-version: 2026-10-21' \
    -H 'anthropic-beta: experimental-claude-tag-2026-10-21' \
    -H "Authorization: Bearer $ANTHROPIC_API_KEY" \
    -d '{
          "action": {
            "type": "allow"
          },
          "match": {
            "hosts": [
              "example.com"
            ]
          }
        }'
```

#### Response (200)

```json
{
  "id": "apr_01SvpyRQK3nN6eH9uhRA7n1q",
  "action": {
    "type": "allow"
  },
  "bundle_id": "capp_011CZkZjLP1cWxj5EtMmdgbq",
  "created_at": "2026-12-01T17:00:00Z",
  "match": {
    "condition": null,
    "hosts": [
      "example.com"
    ],
    "methods": [
      "GET",
      "HEAD",
      "OPTIONS"
    ],
    "path_patterns": [
      "^/docs(/|$)"
    ],
    "ports": [
      443
    ]
  },
  "read_only": false,
  "type": "bundle_domain",
  "updated_at": "2026-12-01T17:00:00Z"
}
```
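
A block uses the same endpoint with different defaults: leaving out `methods` and `ports` covers every method and every port. A minimal sketch, where `block_host` is a hypothetical helper and the host is assumed to need no JSON escaping:

```bash
# Hypothetical helper: block one host entry on every method, port, and path.
# Assumption: the host needs no JSON escaping.
block_host() {
  local bundle_id="$1" host="$2"
  # `*` cannot be used in a block, so refuse it before sending.
  if [ "$host" = '*' ]; then
    echo "cannot block *" >&2
    return 1
  fi
  curl -sS "https://api.anthropic.com/v1/organizations/claude_tag/bundles/$bundle_id/domains" \
    -H 'Content-Type: application/json' \
    -H 'anthropic-version: 2026-10-21' \
    -H 'anthropic-beta: experimental-claude-tag-2026-10-21' \
    -H "Authorization: Bearer $ANTHROPIC_API_KEY" \
    -d "{\"action\":{\"type\":\"block\"},\"match\":{\"hosts\":[\"$host\"]}}"
}
```

For example, `block_host "$BUNDLE_ID" '*.example.com'` blocks the hosts under `example.com` but not `example.com` itself.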

## Get Bundle Domain

**GET** `/v1/organizations/claude_tag/bundles/{bundle_id}/domains/{domain_id}`

Get one Bundle Domain.

### Path parameters

- `bundle_id: string`

  The Bundle's identifier, starting with `capp_`.

- `domain_id: string`

  The Bundle Domain's identifier, starting with `apr_`.

### Headers

- `"anthropic-version": optional string`

  The version of the Claude API you want to use.

  Read more about versioning and our version history [here](https://platform.claude.com/docs/en/api/versioning?sdk=http).

- `"anthropic-beta": optional array of AnthropicBeta`

  This endpoint is in beta: requests must send `experimental-claude-tag-2026-10-21` in this header.

  - `string`

  - `"computer-use-2024-10-22"`

  - `"computer-use-2025-01-24"`

  - `"output-128k-2025-02-19"`

  - `"mcp-client-2025-04-04"`

  - `"mcp-client-2025-11-20"`

  - `"dev-full-thinking-2025-05-14"`

  - `"interleaved-thinking-2025-05-14"`

  - `"code-execution-2025-05-22"`

  - `"context-1m-2025-08-07"`

  - `"context-management-2025-06-27"`

  - `"model-context-window-exceeded-2025-08-26"`

  - `"fast-mode-2026-02-01"`

  - `"output-300k-2026-03-24"`

  - `"user-profiles-2026-03-24"`

  - `"user-profiles-2026-08-18"`

  - `"user-profiles-2026-09-04"`

  - `"advisor-tool-2026-03-01"`

  - `"managed-agents-2026-04-01"`

  - `"dreaming-2026-04-21"`

  - `"thinking-token-count-2026-05-13"`

  - `"server-side-fallback-2026-06-01"`

  - `"server-side-fallback-2026-07-01"`

  - `"fallback-credit-2026-06-01"`

  - `"fallback-credit-2026-07-01"`

  - `"agent-memory-2026-07-22"`

  - `"mid-conversation-tool-changes-2026-07-01"`

  - `"compact-2026-01-12"`

  - `"computer-use-2025-11-24"`

  - `"mcp-tunnels-2026-06-22"`

  - `"structured-outputs-2025-11-13"`

  - `"task-budgets-2026-03-13"`

  - `"thinking-display-updates-2026-08-18"`

  - `"mid-conversation-output-config-2026-07-01"`

  - `"thinking-binding-controls-2026-08-01"`

  - `"mid-conversation-system-clear-at-2026-08-21"`

  - `"compact-2026-09-04"`

  - `"inline-tools-2026-09-15"`

  - `"mcp-client-2026-09-15"`

  - `"ce-plugins-2026-09-01"`

  - `"spend-limit-reads-2026-09-26"`

  - `"telemetry-destinations-2026-08-11"`

  - `"webhooks-2026-10-07"`

  - `"admin-user-sign-out-2026-10-08"`

  - `"message-threads-2026-08-12"`

  - `"analytics-usage-cost-2026-08-24"`

  - `"experimental-claude-tag-2026-10-21"`

  - `"admin-ip-allowlist-2026-10-22"`

  - `"ce-claude-code-managed-settings-2026-10-06"`

  - `"ce-connectors-2026-09-16"`

  - `"ce-project-tags-2026-10-09"`

  - `"efs-2026-10-01"`

  - `"google-managed-data-controls-2026-09-01"`

  - `"mcp-client-2026-11-21"`

  - `"platform-efs-attestation-2026-11-05"`

  - `"resumption-2026-10-08"`

  - `"thinking-display-titles-2026-12-01"`

  - `"user-profiles-billing-2026-10-01"`

### Returns

- `BetaClaudeTagBundleDomain object`

  A network rule of a Bundle. It allows or blocks requests in the sessions that can use the Bundle.

  - `type: "bundle_domain"`

  - `id: string`

    The Bundle Domain's identifier. Starts with `apr_`.

  - `action: BetaClaudeTagBundleDomainAction`

    What happens to the requests that `match` covers.

    - `BetaClaudeTagBundleDomainAllow object`

      Let the requests through.

      - `type: "allow"`

    - `BetaClaudeTagBundleDomainBlock object`

      Refuse the requests.

      - `type: "block"`

  - `bundle_id: string`

    The Bundle's identifier. Starts with `capp_`.

  - `created_at: string`

    Time the Bundle Domain was created.

    format: date-time

  - `match: BetaClaudeTagBundleDomainMatch`

    The requests the Bundle Domain covers.

    - `condition: string or null`

      A CEL expression that the requests must also satisfy. Null when there is none. This API cannot set it.

    - `hosts: array of string`

      The hosts. An entry is a hostname, or `*.` followed by a domain, which covers the hosts under that domain and not the domain itself. `["*"]` covers every host. Never empty.

    - `methods: array of BetaClaudeTagBundleDomainMethod or null`

      The HTTP methods. Null covers every method.

      - `"GET"`

      - `"HEAD"`

      - `"POST"`

      - `"PUT"`

      - `"PATCH"`

      - `"DELETE"`

      - `"OPTIONS"`

    - `path_patterns: array of string or null`

      RE2 regular expressions for the paths. Null covers every path.

    - `ports: array of number or null`

      The ports. Null covers every port.

  - `read_only: boolean`

    True when this API cannot update or delete the Bundle Domain.

  - `updated_at: string`

    Time of the last change to the Bundle Domain.

    format: date-time

### Errors

Any method can also return the general [HTTP errors](https://platform.claude.com/docs/en/api/errors?sdk=http).

Each code below is the value of `error.details.error_code` in the response body.

- `api_key_scope_missing` (HTTP status 403)

  The API key lacks the scope the request needs: `read:claude_tag` for a read, `write:claude_tag` for a change.

- `claude_tag_writes_not_enabled` (HTTP status 403)

  Changes through the Claude Tag API are not enabled for the organization.

- `compliance_configuration_restricted` (HTTP status 403)

  The organization's compliance configuration does not let Claude Tag store anything new.

- `organization_level_scoped_api_key_required` (HTTP status 403)

  The credential is not a scoped API key that is bound at the organization level.

### Example

```bash
curl https://api.anthropic.com/v1/organizations/claude_tag/bundles/$BUNDLE_ID/domains/$DOMAIN_ID \
    -H 'anthropic-version: 2026-10-21' \
    -H 'anthropic-beta: experimental-claude-tag-2026-10-21' \
    -H "Authorization: Bearer $ANTHROPIC_API_KEY"
```

#### Response (200)

```json
{
  "id": "apr_01SvpyRQK3nN6eH9uhRA7n1q",
  "action": {
    "type": "allow"
  },
  "bundle_id": "capp_011CZkZjLP1cWxj5EtMmdgbq",
  "created_at": "2026-12-01T17:00:00Z",
  "match": {
    "condition": null,
    "hosts": [
      "example.com"
    ],
    "methods": [
      "GET",
      "HEAD",
      "OPTIONS"
    ],
    "path_patterns": [
      "^/docs(/|$)"
    ],
    "ports": [
      443
    ]
  },
  "read_only": false,
  "type": "bundle_domain",
  "updated_at": "2026-12-01T17:00:00Z"
}
```
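
One use of this response is to check `read_only` before trying an update or a delete. A minimal sketch, where `is_editable` is a hypothetical helper and `grep` stands in for a JSON parser:

```bash
# Hypothetical helper: succeed only when the Bundle Domain has "read_only": false.
# Assumption: the key and its value are on the same line of the response.
is_editable() {
  local bundle_id="$1" domain_id="$2" body
  body=$(curl -fsS \
    "https://api.anthropic.com/v1/organizations/claude_tag/bundles/$bundle_id/domains/$domain_id" \
    -H 'anthropic-version: 2026-10-21' \
    -H 'anthropic-beta: experimental-claude-tag-2026-10-21' \
    -H "Authorization: Bearer $ANTHROPIC_API_KEY") || return 1
  printf '%s\n' "$body" | grep -Eq '"read_only"[[:space:]]*:[[:space:]]*false'
}
```

A successful check does not guarantee that a change goes through, since other errors can still apply.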

## Update Bundle Domain

**POST** `/v1/organizations/claude_tag/bundles/{bundle_id}/domains/{domain_id}`

Change a Bundle Domain. It keeps its identifier. A field you leave out stays unchanged, including a field inside `match`. A request that changes `action` must also send `ports`, `methods`, and `path_patterns`.
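
A change of `action` could look like this minimal sketch, which sends all three required `match` fields and leaves `hosts` unchanged. The helper name `set_action` is hypothetical, and reusing the create defaults as the field values is an assumption; send whatever values the rule needs.

```bash
# Hypothetical helper: switch a Bundle Domain to "allow" or "block".
set_action() {
  local bundle_id="$1" domain_id="$2" action="$3" match
  # Assumption: the values mirror the create defaults for each action.
  case "$action" in
    # `ports` cannot be null for an allow.
    allow) match='{"ports":[443],"methods":["GET","HEAD","OPTIONS"],"path_patterns":null}' ;;
    block) match='{"ports":null,"methods":null,"path_patterns":null}' ;;
    *) echo "action must be allow or block" >&2; return 1 ;;
  esac
  curl -sS \
    "https://api.anthropic.com/v1/organizations/claude_tag/bundles/$bundle_id/domains/$domain_id" \
    -H 'Content-Type: application/json' \
    -H 'anthropic-version: 2026-10-21' \
    -H 'anthropic-beta: experimental-claude-tag-2026-10-21' \
    -H "Authorization: Bearer $ANTHROPIC_API_KEY" \
    -d "{\"action\":{\"type\":\"$action\"},\"match\":$match}"
}
```

Call it as `set_action "$BUNDLE_ID" "$DOMAIN_ID" block`.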

### Path parameters

- `bundle_id: string`

  The Bundle's identifier, starting with `capp_`.

- `domain_id: string`

  The Bundle Domain's identifier, starting with `apr_`.

### Headers

- `"anthropic-version": optional string`

  The version of the Claude API you want to use.

  Read more about versioning and our version history [here](https://platform.claude.com/docs/en/api/versioning?sdk=http).

- `"anthropic-beta": optional array of AnthropicBeta`

  This endpoint is in beta: requests must send `experimental-claude-tag-2026-10-21` in this header.

  - `string`

  - `"computer-use-2024-10-22"`

  - `"computer-use-2025-01-24"`

  - `"output-128k-2025-02-19"`

  - `"mcp-client-2025-04-04"`

  - `"mcp-client-2025-11-20"`

  - `"dev-full-thinking-2025-05-14"`

  - `"interleaved-thinking-2025-05-14"`

  - `"code-execution-2025-05-22"`

  - `"context-1m-2025-08-07"`

  - `"context-management-2025-06-27"`

  - `"model-context-window-exceeded-2025-08-26"`

  - `"fast-mode-2026-02-01"`

  - `"output-300k-2026-03-24"`

  - `"user-profiles-2026-03-24"`

  - `"user-profiles-2026-08-18"`

  - `"user-profiles-2026-09-04"`

  - `"advisor-tool-2026-03-01"`

  - `"managed-agents-2026-04-01"`

  - `"dreaming-2026-04-21"`

  - `"thinking-token-count-2026-05-13"`

  - `"server-side-fallback-2026-06-01"`

  - `"server-side-fallback-2026-07-01"`

  - `"fallback-credit-2026-06-01"`

  - `"fallback-credit-2026-07-01"`

  - `"agent-memory-2026-07-22"`

  - `"mid-conversation-tool-changes-2026-07-01"`

  - `"compact-2026-01-12"`

  - `"computer-use-2025-11-24"`

  - `"mcp-tunnels-2026-06-22"`

  - `"structured-outputs-2025-11-13"`

  - `"task-budgets-2026-03-13"`

  - `"thinking-display-updates-2026-08-18"`

  - `"mid-conversation-output-config-2026-07-01"`

  - `"thinking-binding-controls-2026-08-01"`

  - `"mid-conversation-system-clear-at-2026-08-21"`

  - `"compact-2026-09-04"`

  - `"inline-tools-2026-09-15"`

  - `"mcp-client-2026-09-15"`

  - `"ce-plugins-2026-09-01"`

  - `"spend-limit-reads-2026-09-26"`

  - `"telemetry-destinations-2026-08-11"`

  - `"webhooks-2026-10-07"`

  - `"admin-user-sign-out-2026-10-08"`

  - `"message-threads-2026-08-12"`

  - `"analytics-usage-cost-2026-08-24"`

  - `"experimental-claude-tag-2026-10-21"`

  - `"admin-ip-allowlist-2026-10-22"`

  - `"ce-claude-code-managed-settings-2026-10-06"`

  - `"ce-connectors-2026-09-16"`

  - `"ce-project-tags-2026-10-09"`

  - `"efs-2026-10-01"`

  - `"google-managed-data-controls-2026-09-01"`

  - `"mcp-client-2026-11-21"`

  - `"platform-efs-attestation-2026-11-05"`

  - `"resumption-2026-10-08"`

  - `"thinking-display-titles-2026-12-01"`

  - `"user-profiles-billing-2026-10-01"`

### Body parameters

- `action: optional BetaClaudeTagBundleDomainAction`

  What happens to the requests that `match` covers.

  - `BetaClaudeTagBundleDomainAllow object`

    Let the requests through.

    - `type: "allow"`

  - `BetaClaudeTagBundleDomainBlock object`

    Refuse the requests.

    - `type: "block"`

- `match: optional BetaClaudeTagBundleDomainMatchUpdate`

  The requests to cover.

  - `hosts: optional array of string`

    The complete list of hosts, which replaces the current list. An entry is a hostname, or `*.` followed by a domain. `*.example.com` does not cover `example.com` itself. To allow every host, send `["*"]`. You cannot use `*` in a block or with other hosts.

  - `methods: optional array of BetaClaudeTagBundleDomainMethod or null`

    The complete list of HTTP methods, which replaces the current list. Null covers every method, including `POST` and `DELETE`.

    - `"GET"`

    - `"HEAD"`

    - `"POST"`

    - `"PUT"`

    - `"PATCH"`

    - `"DELETE"`

    - `"OPTIONS"`

  - `path_patterns: optional array of string or null`

    The complete list of RE2 regular expressions for the paths, which replaces the current list. A pattern can match anywhere in the path. Null covers every path.

  - `ports: optional array of number or null`

    The complete list of port numbers, which replaces the current list. Null covers every port. It cannot be null for an allow.
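
Each list in `match` is sent whole, so adding a host means sending the existing hosts along with the new one. A minimal sketch, where `set_hosts` is a hypothetical helper and the hosts are assumed to need no JSON escaping:

```bash
# Hypothetical helper: set the full host list; other `match` fields stay unchanged.
# Usage: set_hosts BUNDLE_ID DOMAIN_ID HOST...
set_hosts() {
  local bundle_id="$1" domain_id="$2" hosts="" host
  shift 2
  # Assumption: the hosts need no JSON escaping. Join them as "a","b",...
  for host in "$@"; do
    hosts="${hosts:+$hosts,}\"$host\""
  done
  curl -sS \
    "https://api.anthropic.com/v1/organizations/claude_tag/bundles/$bundle_id/domains/$domain_id" \
    -H 'Content-Type: application/json' \
    -H 'anthropic-version: 2026-10-21' \
    -H 'anthropic-beta: experimental-claude-tag-2026-10-21' \
    -H "Authorization: Bearer $ANTHROPIC_API_KEY" \
    -d "{\"match\":{\"hosts\":[$hosts]}}"
}
```

To add `*.example.com` to a rule that covers `example.com`, pass both: `set_hosts "$BUNDLE_ID" "$DOMAIN_ID" example.com '*.example.com'`.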

### Returns

- `BetaClaudeTagBundleDomain object`

  A network rule of a Bundle. It allows or blocks requests in the sessions that can use the Bundle.

  - `type: "bundle_domain"`

  - `id: string`

    The Bundle Domain's identifier. Starts with `apr_`.

  - `action: BetaClaudeTagBundleDomainAction`

    What happens to the requests that `match` covers.

    - `BetaClaudeTagBundleDomainAllow object`

      Let the requests through.

      - `type: "allow"`

    - `BetaClaudeTagBundleDomainBlock object`

      Refuse the requests.

      - `type: "block"`

  - `bundle_id: string`

    The Bundle's identifier. Starts with `capp_`.

  - `created_at: string`

    Time the Bundle Domain was created.

    format: date-time

  - `match: BetaClaudeTagBundleDomainMatch`

    The requests the Bundle Domain covers.

    - `condition: string or null`

      A CEL expression that the requests must also satisfy. Null when there is none. This API cannot set it.

    - `hosts: array of string`

      The hosts. An entry is a hostname, or `*.` followed by a domain, which covers the hosts under that domain and not the domain itself. `["*"]` covers every host. Never empty.

    - `methods: array of BetaClaudeTagBundleDomainMethod or null`

      The HTTP methods. Null covers every method.

      - `"GET"`

      - `"HEAD"`

      - `"POST"`

      - `"PUT"`

      - `"PATCH"`

      - `"DELETE"`

      - `"OPTIONS"`

    - `path_patterns: array of string or null`

      RE2 regular expressions for the paths. Null covers every path.

    - `ports: array of number or null`

      The ports. Null covers every port.

  - `read_only: boolean`

    True when this API cannot update or delete the Bundle Domain.

  - `updated_at: string`

    Time of the last change to the Bundle Domain.

    format: date-time

### Errors

Any method can also return the general [HTTP errors](https://platform.claude.com/docs/en/api/errors?sdk=http).

Each code below is the value of `error.details.error_code` in the response body.

- `bundle_attachment_not_supported` (HTTP status 400)

  The Bundle has an attachment this API does not support editing, so the Bundle can be changed only in claude.ai.

- `bundle_on_call` (HTTP status 400)

  This Bundle is managed in claude.ai and can't be changed through the API.

- `cmek_not_ruled_out` (HTTP status 400)

  The request is not supported for an organization that may use customer-managed encryption keys.

- `cmek_operation_unsupported` (HTTP status 400)

  The request is not supported for an organization that uses customer-managed encryption keys.

- `credential_host_restricted` (HTTP status 400)

  The organization has a network rule that blocks requests to a host in the request or requires approval for them.

- `domain_limit_exceeded` (HTTP status 400)

  The Bundle already holds the maximum number of Bundle Domains. Only a create request returns this code.

- `domain_read_only` (HTTP status 400)

  The Bundle Domain is read-only.

- `api_key_scope_missing` (HTTP status 403)

  The API key lacks the scope the request needs: `read:claude_tag` for a read, `write:claude_tag` for a change.

- `claude_tag_writes_not_enabled` (HTTP status 403)

  Changes through the Claude Tag API are not enabled for the organization.

- `compliance_configuration_restricted` (HTTP status 403)

  The organization's compliance configuration does not let Claude Tag store anything new.

- `organization_level_scoped_api_key_required` (HTTP status 403)

  The credential is not a scoped API key that is bound at the organization level.

- `remote_sessions_not_enabled` (HTTP status 403)

  Remote sessions are not enabled for the organization.

- `domain_already_exists` (HTTP status 409)

  Another Bundle Domain of the Bundle has the same `match` and `action`.

- `slack_channel_set_up_settings_conflict` (HTTP status 409)

  The request set up the channel, and something else then changed or removed it. No part of `settings` was stored.

### Example

```bash
curl https://api.anthropic.com/v1/organizations/claude_tag/bundles/$BUNDLE_ID/domains/$DOMAIN_ID \
    -H 'Content-Type: application/json' \
    -H 'anthropic-version: 2026-10-21' \
    -H 'anthropic-beta: experimental-claude-tag-2026-10-21' \
    -H "Authorization: Bearer $ANTHROPIC_API_KEY" \
    -d '{
          "match": {
            "hosts": [
              "example.com",
              "*.example.com"
            ]
          }
        }'
```

#### Response (200)

```json
{
  "id": "apr_01SvpyRQK3nN6eH9uhRA7n1q",
  "action": {
    "type": "allow"
  },
  "bundle_id": "capp_011CZkZjLP1cWxj5EtMmdgbq",
  "created_at": "2026-12-01T17:00:00Z",
  "match": {
    "condition": null,
    "hosts": [
      "example.com"
    ],
    "methods": [
      "GET",
      "HEAD",
      "OPTIONS"
    ],
    "path_patterns": [
      "^/docs(/|$)"
    ],
    "ports": [
      443
    ]
  },
  "read_only": false,
  "type": "bundle_domain",
  "updated_at": "2026-12-01T17:00:00Z"
}
```

## Delete Bundle Domain

**DELETE** `/v1/organizations/claude_tag/bundles/{bundle_id}/domains/{domain_id}`

Delete a Bundle Domain. Requests that it allowed or blocked are then decided by whatever else still covers them.

### Path parameters

- `bundle_id: string`

  The Bundle's identifier, starting with `capp_`.

- `domain_id: string`

  The Bundle Domain's identifier, starting with `apr_`.

### Headers

- `"anthropic-version": optional string`

  The version of the Claude API you want to use.

  Read more about versioning and our version history [here](https://platform.claude.com/docs/en/api/versioning?sdk=http).

- `"anthropic-beta": optional array of AnthropicBeta`

  This endpoint is in beta: requests must send `experimental-claude-tag-2026-10-21` in this header.

  - `string`

  - `"computer-use-2024-10-22"`

  - `"computer-use-2025-01-24"`

  - `"output-128k-2025-02-19"`

  - `"mcp-client-2025-04-04"`

  - `"mcp-client-2025-11-20"`

  - `"dev-full-thinking-2025-05-14"`

  - `"interleaved-thinking-2025-05-14"`

  - `"code-execution-2025-05-22"`

  - `"context-1m-2025-08-07"`

  - `"context-management-2025-06-27"`

  - `"model-context-window-exceeded-2025-08-26"`

  - `"fast-mode-2026-02-01"`

  - `"output-300k-2026-03-24"`

  - `"user-profiles-2026-03-24"`

  - `"user-profiles-2026-08-18"`

  - `"user-profiles-2026-09-04"`

  - `"advisor-tool-2026-03-01"`

  - `"managed-agents-2026-04-01"`

  - `"dreaming-2026-04-21"`

  - `"thinking-token-count-2026-05-13"`

  - `"server-side-fallback-2026-06-01"`

  - `"server-side-fallback-2026-07-01"`

  - `"fallback-credit-2026-06-01"`

  - `"fallback-credit-2026-07-01"`

  - `"agent-memory-2026-07-22"`

  - `"mid-conversation-tool-changes-2026-07-01"`

  - `"compact-2026-01-12"`

  - `"computer-use-2025-11-24"`

  - `"mcp-tunnels-2026-06-22"`

  - `"structured-outputs-2025-11-13"`

  - `"task-budgets-2026-03-13"`

  - `"thinking-display-updates-2026-08-18"`

  - `"mid-conversation-output-config-2026-07-01"`

  - `"thinking-binding-controls-2026-08-01"`

  - `"mid-conversation-system-clear-at-2026-08-21"`

  - `"compact-2026-09-04"`

  - `"inline-tools-2026-09-15"`

  - `"mcp-client-2026-09-15"`

  - `"ce-plugins-2026-09-01"`

  - `"spend-limit-reads-2026-09-26"`

  - `"telemetry-destinations-2026-08-11"`

  - `"webhooks-2026-10-07"`

  - `"admin-user-sign-out-2026-10-08"`

  - `"message-threads-2026-08-12"`

  - `"analytics-usage-cost-2026-08-24"`

  - `"experimental-claude-tag-2026-10-21"`

  - `"admin-ip-allowlist-2026-10-22"`

  - `"ce-claude-code-managed-settings-2026-10-06"`

  - `"ce-connectors-2026-09-16"`

  - `"ce-project-tags-2026-10-09"`

  - `"efs-2026-10-01"`

  - `"google-managed-data-controls-2026-09-01"`

  - `"mcp-client-2026-11-21"`

  - `"platform-efs-attestation-2026-11-05"`

  - `"resumption-2026-10-08"`

  - `"thinking-display-titles-2026-12-01"`

  - `"user-profiles-billing-2026-10-01"`

### Returns

- `BetaClaudeTagDeletedBundleDomain object`

  Confirms that a Bundle Domain was deleted.

  - `type: "bundle_domain_deleted"`

  - `bundle_domain_id: string`

    The identifier of the deleted Bundle Domain.

### Errors

Any method can also return the general [HTTP errors](https://platform.claude.com/docs/en/api/errors?sdk=http).

Each code below is the value of `error.details.error_code` in the response body.

- `bundle_attachment_not_supported` (HTTP status 400)

  The Bundle has an attachment that this API cannot edit, so the Bundle can be changed only in claude.ai.

- `bundle_on_call` (HTTP status 400)

  This Bundle is managed in claude.ai and can't be changed through the API.

- `domain_read_only` (HTTP status 400)

  The Bundle Domain is read-only.

- `api_key_scope_missing` (HTTP status 403)

  The API key lacks the scope the request needs: `read:claude_tag` for a read, `write:claude_tag` for a change.

- `claude_tag_writes_not_enabled` (HTTP status 403)

  Changes through the Claude Tag API are not enabled for the organization.

- `compliance_configuration_restricted` (HTTP status 403)

  The organization's compliance configuration does not let Claude Tag store anything new.

- `organization_level_scoped_api_key_required` (HTTP status 403)

  The credential is not a scoped API key that is bound at the organization level.

- `slack_channel_set_up_settings_conflict` (HTTP status 409)

  The request set up the channel, and something else then changed or removed it. None of `settings` was stored.
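
A client can branch on these codes rather than on the HTTP status alone, since several codes share a status. The following is a minimal sketch: the helpers `error_code` and `next_step`, the suggested next steps, and the abbreviated error body are illustrative assumptions, not part of the API. It extracts the code with `sed`, which assumes the key appears once in the body.

```bash
# Hypothetical helper: print error.details.error_code from a JSON body on stdin.
# Assumption: the key appears once and its value has no escaped quotes.
error_code() {
  sed -n 's/.*"error_code"[[:space:]]*:[[:space:]]*"\([^"]*\)".*/\1/p'
}

# Hypothetical helper: suggest a next step for an error code.
next_step() {
  case "$1" in
    bundle_attachment_not_supported | bundle_on_call)
      echo "change the Bundle in claude.ai" ;;
    domain_read_only)
      echo "skip: the Bundle Domain is read-only" ;;
    api_key_scope_missing)
      echo "use a key with the write:claude_tag scope" ;;
    organization_level_scoped_api_key_required)
      echo "use a scoped key bound at the organization level" ;;
    claude_tag_writes_not_enabled | compliance_configuration_restricted)
      echo "check the organization's configuration" ;;
    slack_channel_set_up_settings_conflict)
      echo "check the channel before retrying" ;;
    *)
      # Codes not listed here fall back to the general HTTP errors.
      echo "see the general HTTP errors" ;;
  esac
}

# Abbreviated, assumed error body: only the documented path is shown.
body='{"error": {"details": {"error_code": "domain_read_only"}}}'
next_step "$(printf '%s\n' "$body" | error_code)"
# prints: skip: the Bundle Domain is read-only
```

A real JSON parser is a safer choice than `sed` in production code.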

### Example

```bash
curl https://api.anthropic.com/v1/organizations/claude_tag/bundles/$BUNDLE_ID/domains/$DOMAIN_ID \
    -X DELETE \
    -H 'anthropic-version: 2026-10-21' \
    -H 'anthropic-beta: experimental-claude-tag-2026-10-21' \
    -H "Authorization: Bearer $ANTHROPIC_API_KEY"
```

#### Response (200)

```json
{
  "bundle_domain_id": "bundle_domain_id",
  "type": "bundle_domain_deleted"
}
```
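
By default `curl` exits with 0 even when the server returns an error status, so a script needs to check the status itself. The following sketch wraps the same request in a hypothetical `delete_bundle_domain` function. It assumes `ANTHROPIC_API_KEY` is set and treats any status other than 200 as a failure.

```bash
# Hypothetical helper: delete_bundle_domain BUNDLE_ID DOMAIN_ID
# Prints the response body on success; returns non-zero otherwise.
delete_bundle_domain() {
  # Catch swapped arguments using the documented identifier prefixes.
  case "$1/$2" in
    capp_*/apr_*) ;;
    *) echo "expected a capp_ ID followed by an apr_ ID" >&2; return 2 ;;
  esac

  url="https://api.anthropic.com/v1/organizations/claude_tag/bundles/$1/domains/$2"

  # -w appends the HTTP status code as the last line of the output.
  response=$(curl -sS -w '\n%{http_code}' -X DELETE "$url" \
    -H 'anthropic-version: 2026-10-21' \
    -H 'anthropic-beta: experimental-claude-tag-2026-10-21' \
    -H "Authorization: Bearer $ANTHROPIC_API_KEY") || return 1

  http_status=$(printf '%s\n' "$response" | tail -n 1)
  response_body=$(printf '%s\n' "$response" | sed '$d')

  # Assumption: only 200 counts as success.
  if [ "$http_status" = 200 ]; then
    printf '%s\n' "$response_body"
  else
    printf 'HTTP %s: %s\n' "$http_status" "$response_body" >&2
    return 1
  fi
}
```

Call it as `delete_bundle_domain "$BUNDLE_ID" "$DOMAIN_ID"`.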

## Domain types

### Beta Claude Tag Bundle Domain

- `BetaClaudeTagBundleDomain object`

  A network rule that belongs to a Bundle. It allows or blocks requests in the sessions that can use the Bundle.

  - `type: "bundle_domain"`

  - `id: string`

    The Bundle Domain's identifier. Starts with `apr_`.

  - `action: BetaClaudeTagBundleDomainAction`

    What happens to the requests that `match` covers.

    - `BetaClaudeTagBundleDomainAllow object`

      Let the requests through.

      - `type: "allow"`

    - `BetaClaudeTagBundleDomainBlock object`

      Refuse the requests.

      - `type: "block"`

  - `bundle_id: string`

    The Bundle's identifier. Starts with `capp_`.

  - `created_at: string`

    Time the Bundle Domain was created.

    format: date-time

  - `match: BetaClaudeTagBundleDomainMatch`

    The requests that the Bundle Domain covers.

    - `condition: string or null`

      A CEL (Common Expression Language) expression that covered requests must also satisfy. Null when there is none. This API cannot set it.

    - `hosts: array of string`

      The hosts. Each entry is a hostname, or `*.` followed by a domain, which covers the hosts under that domain but not the domain itself. `["*"]` covers every host. The list is never empty.

    - `methods: array of BetaClaudeTagBundleDomainMethod or null`

      The HTTP methods. Null covers every method.

      - `"GET"`

      - `"HEAD"`

      - `"POST"`

      - `"PUT"`

      - `"PATCH"`

      - `"DELETE"`

      - `"OPTIONS"`

    - `path_patterns: array of string or null`

      RE2 regular expressions for the paths. Null covers every path.

    - `ports: array of number or null`

      The port numbers. Null covers every port.

  - `read_only: boolean`

    True when this API cannot update or delete the Bundle Domain.

  - `updated_at: string`

    Time of the last change to the Bundle Domain.

    format: date-time
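
Checking `read_only` before a change can avoid a `domain_read_only` error. The following is a minimal sketch: `is_editable` is a hypothetical helper, the object is abbreviated, and the text match assumes the input holds a single Bundle Domain object.

```bash
# Hypothetical helper: succeed when the Bundle Domain on stdin has read_only false.
# Assumption: stdin holds exactly one Bundle Domain object.
is_editable() {
  grep -Eq '"read_only"[[:space:]]*:[[:space:]]*false'
}

# Abbreviated object; the other fields are left out.
domain='{"id": "apr_01SvpyRQK3nN6eH9uhRA7n1q", "read_only": false}'

if printf '%s\n' "$domain" | is_editable; then
  echo "editable"
else
  echo "read-only"
fi
# prints: editable
```

A value of `false` does not guarantee success, because a change can still fail with another error, such as `bundle_on_call`.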

### Beta Claude Tag Bundle Domain Action

- `BetaClaudeTagBundleDomainAction = BetaClaudeTagBundleDomainAllow or BetaClaudeTagBundleDomainBlock`

  What happens to the covered requests. More action types may be added.

  - `BetaClaudeTagBundleDomainAllow object`

    Let the requests through.

    - `type: "allow"`

  - `BetaClaudeTagBundleDomainBlock object`

    Refuse the requests.

    - `type: "block"`
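
Because new action types can appear, a client should not assume that anything other than `allow` is `block`. One way to handle this is sketched here; `describe_action` is a hypothetical helper, and reporting an unknown type as an error is an assumed design choice.

```bash
# Hypothetical helper: describe the value of action.type.
describe_action() {
  case "$1" in
    allow) echo "requests are let through" ;;
    block) echo "requests are refused" ;;
    *)
      # Assumption: surface an unknown type instead of guessing its meaning.
      echo "unrecognized action type: $1" >&2
      return 1 ;;
  esac
}

describe_action allow   # prints: requests are let through
describe_action block   # prints: requests are refused
```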

### Beta Claude Tag Bundle Domain Allow

- `BetaClaudeTagBundleDomainAllow object`

  Let the requests through.

  - `type: "allow"`

### Beta Claude Tag Bundle Domain Block

- `BetaClaudeTagBundleDomainBlock object`

  Refuse the requests.

  - `type: "block"`

### Beta Claude Tag Bundle Domain Match

- `BetaClaudeTagBundleDomainMatch object`

  The requests that a Bundle Domain covers. A request is covered only when it matches every field.

  - `condition: string or null`

    A CEL (Common Expression Language) expression that covered requests must also satisfy. Null when there is none. This API cannot set it.

  - `hosts: array of string`

    The hosts. Each entry is a hostname, or `*.` followed by a domain, which covers the hosts under that domain but not the domain itself. `["*"]` covers every host. The list is never empty.

  - `methods: array of BetaClaudeTagBundleDomainMethod or null`

    The HTTP methods. Null covers every method.

    - `"GET"`

    - `"HEAD"`

    - `"POST"`

    - `"PUT"`

    - `"PATCH"`

    - `"DELETE"`

    - `"OPTIONS"`

  - `path_patterns: array of string or null`

    RE2 regular expressions for the paths. Null covers every path.

  - `ports: array of number or null`

    The port numbers. Null covers every port.
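
The matching rules above can be approximated locally to reason about what a Bundle Domain covers. This is a sketch, not the service's matcher. The helper names are hypothetical. It ignores `condition` and uses `grep -E` (POSIX ERE) in place of RE2.

```bash
# Space-separated lists; an empty string stands in for null.
HOSTS='example.com *.example.com'
METHODS='GET HEAD OPTIONS'
PATH_PATTERNS='^/docs(/|$)'
PORTS='443'

# Hypothetical helper: host_matches ENTRY HOST
host_matches() {
  case "$1" in
    '*') return 0 ;;
    '*.'*)
      suffix=${1#?}  # "*.example.com" becomes ".example.com"
      # Covers the hosts under the domain and not the domain itself.
      case "$2" in ?*"$suffix") return 0 ;; esac
      return 1 ;;
    *) [ "$1" = "$2" ] ;;
  esac
}

# Hypothetical helper: in_list VALUE LIST (an empty list covers every value)
in_list() (
  [ -z "$2" ] && exit 0
  for item in $2; do [ "$item" = "$1" ] && exit 0; done
  exit 1
)

# Hypothetical helper: covers METHOD HOST PORT PATH
covers() (
  set -f  # keep "*" entries from expanding to file names
  in_list "$1" "$METHODS" || exit 1
  in_list "$3" "$PORTS" || exit 1
  found=no
  for entry in $HOSTS; do host_matches "$entry" "$2" && found=yes; done
  [ "$found" = yes ] || exit 1
  [ -z "$PATH_PATTERNS" ] && exit 0
  # ERE stands in for RE2.
  for pattern in $PATH_PATTERNS; do
    printf '%s\n' "$4" | grep -Eq -e "$pattern" && exit 0
  done
  exit 1
)

covers GET docs.example.com 443 /docs/intro && echo "covered"  # prints: covered
covers POST example.com 443 /docs || echo "not covered"        # prints: not covered
```

Listing both `example.com` and `*.example.com` is what covers the domain and the hosts under it.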

### Beta Claude Tag Bundle Domain Match Param

- `BetaClaudeTagBundleDomainMatchParam object`

  The requests to cover.

  - `hosts: array of string`

    The hosts. Each entry is a hostname, or `*.` followed by a domain. `*.example.com` does not cover `example.com` itself. To allow every host, send `["*"]`. You cannot use `*` when the action is `block`, or together with other hosts.

  - `methods: optional array of BetaClaudeTagBundleDomainMethod or null`

    The HTTP methods. Null covers every method, including `POST` and `DELETE`. Defaults to `GET`, `HEAD`, and `OPTIONS` when the action is `allow`, and to every method when it is `block`.

    - `"GET"`

    - `"HEAD"`

    - `"POST"`

    - `"PUT"`

    - `"PATCH"`

    - `"DELETE"`

    - `"OPTIONS"`

  - `path_patterns: optional array of string or null`

    RE2 regular expressions for the paths. A pattern can match anywhere in the path. Null, the default, covers every path.

  - `ports: optional array of number or null`

    The port numbers. Null covers every port. Defaults to `[443]` when the action is `allow`, and to null when it is `block`. It cannot be null when the action is `allow`.
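
The defaults depend on the action, so the same `hosts` list covers more requests in a block than in an allow. The following sketch prints the values that apply when only `hosts` is sent and checks the `*` restriction. `default_match` is a hypothetical helper; writing "every method" as null and rejecting an empty host list are assumptions.

```bash
# Hypothetical helper: default_match ACTION HOST...
# Prints the match values that apply when only hosts are given.
default_match() {
  action=$1
  shift
  # Assumption: at least one host is required.
  [ "$#" -gt 0 ] || { echo "at least one host is required" >&2; return 1; }

  hosts=''
  for host in "$@"; do
    # "*" cannot be used in a block or together with other hosts.
    if [ "$host" = '*' ] && { [ "$action" = block ] || [ "$#" -gt 1 ]; }; then
      echo "* must be the only host, and only in an allow" >&2
      return 1
    fi
    # Assumption: hostnames need no JSON escaping.
    hosts="${hosts:+$hosts, }\"$host\""
  done

  case "$action" in
    allow) methods='["GET", "HEAD", "OPTIONS"]' ports='[443]' ;;
    block) methods=null ports=null ;;  # Assumption: null stands for every method.
    *) echo "unknown action: $action" >&2; return 1 ;;
  esac

  printf '{"hosts": [%s], "methods": %s, "path_patterns": null, "ports": %s}\n' \
    "$hosts" "$methods" "$ports"
}

default_match allow example.com
# {"hosts": ["example.com"], "methods": ["GET", "HEAD", "OPTIONS"], "path_patterns": null, "ports": [443]}
default_match block example.com '*.example.com'
# {"hosts": ["example.com", "*.example.com"], "methods": null, "path_patterns": null, "ports": null}
```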

### Beta Claude Tag Bundle Domain Match Update

- `BetaClaudeTagBundleDomainMatchUpdate object`

  The requests to cover. A field left out is unchanged.

  - `hosts: optional array of string`

    The hosts. The value replaces the whole list. Each entry is a hostname, or `*.` followed by a domain. `*.example.com` does not cover `example.com` itself. To allow every host, send `["*"]`. You cannot use `*` when the action is `block`, or together with other hosts.

  - `methods: optional array of BetaClaudeTagBundleDomainMethod or null`

    The HTTP methods. The value replaces the whole list. Null covers every method, including `POST` and `DELETE`.

    - `"GET"`

    - `"HEAD"`

    - `"POST"`

    - `"PUT"`

    - `"PATCH"`

    - `"DELETE"`

    - `"OPTIONS"`

  - `path_patterns: optional array of string or null`

    RE2 regular expressions for the paths. The value replaces the whole list. A pattern can match anywhere in the path. Null covers every path.

  - `ports: optional array of number or null`

    The port numbers. The value replaces the whole list. Null covers every port, and it cannot be used when the action is `allow`.
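
Leaving a field out keeps its current value, while sending null or a list overwrites it. The following sketch builds update bodies that show the difference. `match_update` is a hypothetical helper, and `example.org` and the existing host list are illustrative assumptions.

```bash
# Hypothetical helper: match_update FIELD JSON_VALUE [FIELD JSON_VALUE]...
# Prints an update body with only the given fields; values must be valid JSON.
match_update() {
  fields=''
  while [ "$#" -ge 2 ]; do
    fields="${fields:+$fields, }\"$1\": $2"
    shift 2
  done
  printf '{"match": {%s}}\n' "$fields"
}

# Add a host. Assumption: example.com is the only current host, so resend it.
match_update hosts '["example.com", "example.org"]'
# {"match": {"hosts": ["example.com", "example.org"]}}

# Cover every path and port 443 only; hosts and methods stay unchanged.
match_update path_patterns null ports '[443]'
# {"match": {"path_patterns": null, "ports": [443]}}
```

The output can be passed to the update request with `-d "$(match_update path_patterns null)"`.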

### Beta Claude Tag Bundle Domain Method

- `BetaClaudeTagBundleDomainMethod = "GET" or "HEAD" or "POST" or 4 more`

  An HTTP method.

  - `"GET"`

  - `"HEAD"`

  - `"POST"`

  - `"PUT"`

  - `"PATCH"`

  - `"DELETE"`

  - `"OPTIONS"`

### Beta Claude Tag Deleted Bundle Domain

- `BetaClaudeTagDeletedBundleDomain object`

  Confirms that a Bundle Domain was deleted.

  - `type: "bundle_domain_deleted"`

  - `bundle_domain_id: string`

    The identifier of the deleted Bundle Domain.