---
title: Download Eligibility List
url: https://platform.claude.com/docs/en/api/beta/user_profiles/eligibility_lists/download
---

# Download Eligibility List

**GET** `/v1/user_profiles/eligibility_lists/{eligibility_list_id}/content`

Download the file for one version of an eligibility list. After downloading, compare the local copy's byte length and SHA-256 digest with the version's `file.size_bytes` and `file.sha256`, and download the file again if either differs. Only platforms that Anthropic has approved for this endpoint can call it.
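
The check-and-redownload step might look like the minimal sketch below. The helper names `verify_download` and `download_verified` and the limit of three attempts are hypothetical. It assumes that `file.sha256` is lowercase hex, that you already have the version's `file.size_bytes` and `file.sha256`, and that `sha256sum` is installed (`shasum -a 256` is a common substitute on macOS).

```bash
# Hypothetical helper: succeeds only if FILE has the expected size and digest.
# Usage: verify_download FILE EXPECTED_SIZE EXPECTED_SHA256
verify_download() {
  local actual_size actual_sha
  actual_size=$(wc -c < "$1" | tr -d ' ')
  # Assumption: file.sha256 is lowercase hex, the format sha256sum prints.
  actual_sha=$(sha256sum < "$1" | cut -d ' ' -f 1)
  [ "$actual_size" = "$2" ] && [ "$actual_sha" = "$3" ]
}

# Hypothetical helper: downloads again on a mismatch, stops on a curl error.
# Usage: download_verified ID OUTPUT_FILE EXPECTED_SIZE EXPECTED_SHA256
download_verified() {
  local attempt
  for attempt in 1 2 3; do  # Assumption: three attempts are enough.
    curl --fail --silent --show-error -o "$2" \
        "https://api.anthropic.com/v1/user_profiles/eligibility_lists/$1/content" \
        -H 'anthropic-version: 2026-10-21' \
        -H 'anthropic-beta: platform-efs-attestation-2026-11-05' \
        -H "Authorization: Bearer $ANTHROPIC_API_KEY" || return 1
    if verify_download "$2" "$3" "$4"; then
      return 0
    fi
    echo "attempt $attempt: size or SHA-256 mismatch" >&2
  done
  return 1
}

# Offline demo with a three-byte sample file containing "abc".
sample=$(mktemp)
printf 'abc' > "$sample"
if verify_download "$sample" 3 \
    ba7816bf8f01cfea414140de5dae2223b00361a396177a9cb410ff61f20015ad; then
  echo "match"  # prints "match"
fi
rm -f "$sample"
```

With `--fail`, an HTTP error ends the loop instead of being treated as a corrupt copy, so only a mismatch triggers another download.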

## Path parameters

- `eligibility_list_id: string`

  The ID (`elst_...`) of the eligibility list version whose file you want to download.

## Headers

- `"anthropic-version": optional string`

  The version of the Claude API you want to use.

  Read more about [versioning and our version history](https://platform.claude.com/docs/en/api/versioning?sdk=http).

- `"anthropic-beta": optional array of AnthropicBeta`

  Although this header is typed as optional, this endpoint is in beta, so requests must include `platform-efs-attestation-2026-11-05` in it.

  - `string`

  - `"computer-use-2024-10-22"`

  - `"computer-use-2025-01-24"`

  - `"output-128k-2025-02-19"`

  - `"mcp-client-2025-04-04"`

  - `"mcp-client-2025-11-20"`

  - `"dev-full-thinking-2025-05-14"`

  - `"interleaved-thinking-2025-05-14"`

  - `"code-execution-2025-05-22"`

  - `"context-1m-2025-08-07"`

  - `"context-management-2025-06-27"`

  - `"model-context-window-exceeded-2025-08-26"`

  - `"fast-mode-2026-02-01"`

  - `"output-300k-2026-03-24"`

  - `"user-profiles-2026-03-24"`

  - `"user-profiles-2026-08-18"`

  - `"user-profiles-2026-09-04"`

  - `"advisor-tool-2026-03-01"`

  - `"managed-agents-2026-04-01"`

  - `"dreaming-2026-04-21"`

  - `"thinking-token-count-2026-05-13"`

  - `"server-side-fallback-2026-06-01"`

  - `"server-side-fallback-2026-07-01"`

  - `"fallback-credit-2026-06-01"`

  - `"fallback-credit-2026-07-01"`

  - `"agent-memory-2026-07-22"`

  - `"mid-conversation-tool-changes-2026-07-01"`

  - `"compact-2026-01-12"`

  - `"computer-use-2025-11-24"`

  - `"mcp-tunnels-2026-06-22"`

  - `"structured-outputs-2025-11-13"`

  - `"task-budgets-2026-03-13"`

  - `"thinking-display-updates-2026-08-18"`

  - `"mid-conversation-output-config-2026-07-01"`

  - `"thinking-binding-controls-2026-08-01"`

  - `"mid-conversation-system-clear-at-2026-08-21"`

  - `"compact-2026-09-04"`

  - `"inline-tools-2026-09-15"`

  - `"mcp-client-2026-09-15"`

  - `"ce-plugins-2026-09-01"`

  - `"spend-limit-reads-2026-09-26"`

  - `"telemetry-destinations-2026-08-11"`

  - `"webhooks-2026-10-07"`

  - `"admin-user-sign-out-2026-10-08"`

  - `"message-threads-2026-08-12"`

  - `"analytics-usage-cost-2026-08-24"`

  - `"experimental-claude-tag-2026-10-21"`

  - `"admin-ip-allowlist-2026-10-22"`

  - `"ce-claude-code-managed-settings-2026-10-06"`

  - `"ce-connectors-2026-09-16"`

  - `"ce-project-tags-2026-10-09"`

  - `"efs-2026-10-01"`

  - `"google-managed-data-controls-2026-09-01"`

  - `"mcp-client-2026-11-21"`

  - `"platform-efs-attestation-2026-11-05"`

  - `"resumption-2026-10-08"`

  - `"thinking-display-titles-2026-12-01"`

  - `"user-profiles-billing-2026-10-01"`

- `"anthropic-workspace-id": optional string`

  Optional header to select the Workspace for this request. The value is a Workspace ID (for example, `wrkspc_011CZkZaBF1tNoB5wlCeusgy`).

  Only needed for credentials that can act on more than one Workspace. A request made with a credential that belongs to a specific Workspace may omit the header; if the header is sent, it must match that Workspace.
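
As a rough sketch of these rules, a script could always send the version and beta headers and add the Workspace header only when it has an ID. The helper name `request_headers` is hypothetical; the header values come from this page.

```bash
# Hypothetical helper: prints one header per line.
# Usage: request_headers [WORKSPACE_ID]
request_headers() {
  echo 'anthropic-version: 2026-10-21'
  # Required while the endpoint is in beta.
  echo 'anthropic-beta: platform-efs-attestation-2026-11-05'
  # Sent only when a Workspace ID is passed in.
  if [ -n "${1:-}" ]; then
    echo "anthropic-workspace-id: $1"
  fi
}

request_headers                                  # two headers
request_headers wrkspc_011CZkZaBF1tNoB5wlCeusgy  # three headers
```

curl 7.55.0 and later can read headers from standard input with `-H @-`, so the function's output can be piped straight into the request alongside the authentication header.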

## Errors

Any method can also return the general [HTTP errors](https://platform.claude.com/docs/en/api/errors?sdk=http).

Each code below is the value of `error.details.error_code` in the response body.

- `eligibility_list_file_retired` (HTTP status 404)

  The version's file has been retired. List the versions again and download the newest.

- `eligibility_list_not_found` (HTTP status 404)

  This ID does not match any eligibility list version that the organization can read.

- `authorization_check_unavailable` (HTTP status 503)

  One of the organization's approvals from Anthropic could not be read at the time of the request, so no action was taken. Retry the request, waiting for the `Retry-After` delay first if the response includes one.
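
Two of these errors share HTTP status 404, so a client likely needs to branch on the error code rather than on the status alone. The sketch below shows one way to do that. The helper name `next_action`, its output strings, and the five-second fallback delay are assumptions, and it handles only a `Retry-After` value given in seconds.

```bash
# Hypothetical helper: prints a suggested next step for an error code.
# Usage: next_action ERROR_CODE [RETRY_AFTER]
next_action() {
  local delay
  case "$1" in
    eligibility_list_file_retired)
      echo "relist" ;;    # List the versions again and download the newest.
    eligibility_list_not_found)
      echo "check-id" ;;  # No version that the organization can read has this ID.
    authorization_check_unavailable)
      case "${2:-}" in
        ''|*[!0-9]*) delay=5 ;;  # Assumed fallback: header missing or not in seconds.
        *) delay=$2 ;;
      esac
      echo "retry-after $delay" ;;
    *)
      echo "general-error" ;;  # Handle as a general HTTP error.
  esac
}

next_action eligibility_list_file_retired       # prints "relist"
next_action authorization_check_unavailable 30  # prints "retry-after 30"
```

If `jq` is available, `jq -r '.error.details.error_code'` reads the code from the response body, and curl's `-D` option saves the response headers so you can look up `Retry-After`.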

## Example

```bash
# Saves the response to a local file named after the version ID.
curl "https://api.anthropic.com/v1/user_profiles/eligibility_lists/$ELIGIBILITY_LIST_ID/content" \
    -H 'anthropic-version: 2026-10-21' \
    -H 'anthropic-beta: platform-efs-attestation-2026-11-05' \
    -H "Authorization: Bearer $ANTHROPIC_API_KEY" \
    -o "$ELIGIBILITY_LIST_ID"
```

## Example (Claude Platform on AWS)

```bash
# Signs the request with AWS SigV4 and saves the response to a local file
# named after the version ID.
curl "https://aws-external-anthropic.$AWS_REGION.api.aws/v1/user_profiles/eligibility_lists/$ELIGIBILITY_LIST_ID/content" \
    -H 'anthropic-version: 2026-10-21' \
    -H 'anthropic-beta: platform-efs-attestation-2026-11-05' \
    --aws-sigv4 "aws:amz:$AWS_REGION:aws-external-anthropic" \
    --user "$AWS_ACCESS_KEY_ID:$AWS_SECRET_ACCESS_KEY" \
    -H "x-amz-security-token: $AWS_SESSION_TOKEN" \
    -H "anthropic-workspace-id: $ANTHROPIC_AWS_WORKSPACE_ID" \
    -o "$ELIGIBILITY_LIST_ID"
```

## Example (Google Cloud, Anthropic managed)

```bash
# Authenticates with Application Default Credentials and saves the response
# to a local file named after the version ID.
curl "https://claude.googleapis.com/v1/projects/$ANTHROPIC_GOOGLE_CLOUD_PROJECT/locations/global/claudeOrganization/invoke/v1/user_profiles/eligibility_lists/$ELIGIBILITY_LIST_ID/content" \
    -H 'anthropic-version: 2026-10-21' \
    -H 'anthropic-beta: platform-efs-attestation-2026-11-05' \
    -H "Authorization: Bearer $(gcloud auth application-default print-access-token)" \
    -o "$ELIGIBILITY_LIST_ID"
```