---
title: Download File
url: https://platform.claude.com/docs/en/api/beta/files/download
---

# Download File

**GET** `/v1/files/{file_id}/content`

Download the content of a File.

## Path parameters

- `file_id: string`

  ID of the File to download.

## Headers

- `"anthropic-version": optional string`

  The version of the Claude API you want to use.

  Read more about [versioning and our version history](https://platform.claude.com/docs/en/api/versioning?sdk=http).

- `"anthropic-beta": optional array of AnthropicBeta`

  Optional header to specify the beta version(s) you want to use.

  - `string`

  - `"computer-use-2024-10-22"`

  - `"computer-use-2025-01-24"`

  - `"output-128k-2025-02-19"`

  - `"mcp-client-2025-04-04"`

  - `"mcp-client-2025-11-20"`

  - `"dev-full-thinking-2025-05-14"`

  - `"interleaved-thinking-2025-05-14"`

  - `"code-execution-2025-05-22"`

  - `"context-1m-2025-08-07"`

  - `"context-management-2025-06-27"`

  - `"model-context-window-exceeded-2025-08-26"`

  - `"fast-mode-2026-02-01"`

  - `"output-300k-2026-03-24"`

  - `"user-profiles-2026-03-24"`

  - `"user-profiles-2026-08-18"`

  - `"user-profiles-2026-09-04"`

  - `"advisor-tool-2026-03-01"`

  - `"managed-agents-2026-04-01"`

  - `"dreaming-2026-04-21"`

  - `"thinking-token-count-2026-05-13"`

  - `"server-side-fallback-2026-06-01"`

  - `"server-side-fallback-2026-07-01"`

  - `"fallback-credit-2026-06-01"`

  - `"fallback-credit-2026-07-01"`

  - `"agent-memory-2026-07-22"`

  - `"mid-conversation-tool-changes-2026-07-01"`

  - `"compact-2026-01-12"`

  - `"computer-use-2025-11-24"`

  - `"mcp-tunnels-2026-06-22"`

  - `"structured-outputs-2025-11-13"`

  - `"task-budgets-2026-03-13"`

  - `"thinking-display-updates-2026-08-18"`

  - `"mid-conversation-output-config-2026-07-01"`

  - `"thinking-binding-controls-2026-08-01"`

  - `"mid-conversation-system-clear-at-2026-08-21"`

  - `"compact-2026-09-04"`

  - `"inline-tools-2026-09-15"`

  - `"mcp-client-2026-09-15"`

  - `"ce-plugins-2026-09-01"`

  - `"spend-limit-reads-2026-09-26"`

  - `"telemetry-destinations-2026-08-11"`

  - `"webhooks-2026-10-07"`

  - `"admin-user-sign-out-2026-10-08"`

  - `"message-threads-2026-08-12"`

  - `"analytics-usage-cost-2026-08-24"`

  - `"experimental-claude-tag-2026-10-21"`

  - `"admin-ip-allowlist-2026-10-22"`

  - `"ce-claude-code-managed-settings-2026-10-06"`

  - `"ce-connectors-2026-09-16"`

  - `"ce-project-tags-2026-10-09"`

  - `"efs-2026-10-01"`

  - `"google-managed-data-controls-2026-09-01"`

  - `"mcp-client-2026-11-21"`

  - `"platform-efs-attestation-2026-11-05"`

  - `"resumption-2026-10-08"`

  - `"thinking-display-titles-2026-12-01"`

  - `"user-profiles-billing-2026-10-01"`

- `"anthropic-workspace-id": optional string`

  Optional header to select the Workspace for this request. The value is a Workspace ID (for example, `wrkspc_011CZkZaBF1tNoB5wlCeusgy`).

  Only needed for credentials that can act on more than one Workspace. A credential that belongs to a specific Workspace may omit it; if sent, it must match that Workspace.
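
The following is a minimal sketch of sending the optional headers only when they have a value. The function `download_with_options` and the variables `BETAS` and `WORKSPACE_ID` are hypothetical names chosen for illustration. Several beta names are joined with commas in a single header.

```bash
# Hypothetical helper, not part of any SDK or CLI.
# Usage: download_with_options FILE_ID OUTPUT_PATH
download_with_options() {
    # ${VAR:+...} expands to nothing when VAR is unset or empty,
    # so each optional header is sent only when it has a value.
    # BETAS holds one or more beta names joined with commas.
    curl "https://api.anthropic.com/v1/files/$1/content" \
        -H 'anthropic-version: 2026-10-21' \
        -H "Authorization: Bearer $ANTHROPIC_API_KEY" \
        ${BETAS:+-H "anthropic-beta: $BETAS"} \
        ${WORKSPACE_ID:+-H "anthropic-workspace-id: $WORKSPACE_ID"} \
        --output "$2"
}
```

A credential that can act on several Workspaces would set `WORKSPACE_ID` before calling the function; a credential tied to one Workspace can leave it unset.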

## Errors

Any method can also return the general [HTTP errors](https://platform.claude.com/docs/en/api/errors?sdk=http).

Each code below is the value of `error.details.error_code` in the response body.

- `claude_code_key_creator_not_member` (HTTP status 400)

  The API key belongs to the Claude Code workspace, and the user who created it is no longer a member of the organization or of that workspace.

- `cmek_key_disabled` (HTTP status 400)

  The workspace's customer-managed encryption key is disabled or revoked. Re-enable the key, then retry.

- `cmek_key_network_blocked` (HTTP status 400)

  The key management service's network access controls blocked the request to the workspace's customer-managed encryption key. The key itself may be healthy.

- `file_not_downloadable` (HTTP status 400)

  The file has `downloadable: false`. Only files generated by a tool, such as the code execution tool, can be downloaded.

- `organization_on_hold` (HTTP status 400)

  Anthropic has disabled the organization for trust and safety reasons. An organization disabled for any other reason, such as billing, does not get this code. `appeal_url`, when present, is where the organization can appeal.

- `file_expired` (HTTP status 404)

  The file's `expires_at` has passed, so its content is no longer available.
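
Because several of these errors share HTTP status 400, a client has to read `error.details.error_code` to tell them apart. One way to do so is sketched here. The function `describe_download_error` is hypothetical, the messages paraphrase the descriptions above, and the sample body is trimmed to the one field this page documents.

```bash
# Hypothetical helper: reads an error response body on stdin
# and prints a short description of its error code.
describe_download_error() {
    local code
    # Assumption: the "error_code" key and its value appear on the same line.
    code=$(sed -n 's/.*"error_code"[[:space:]]*:[[:space:]]*"\([^"]*\)".*/\1/p')
    case "$code" in
        claude_code_key_creator_not_member)
            echo "key creator is no longer a member of the organization or workspace" ;;
        cmek_key_disabled)
            echo "re-enable the encryption key, then retry" ;;
        cmek_key_network_blocked)
            echo "check the key management service's network access controls" ;;
        file_not_downloadable)
            echo "only tool-generated files can be downloaded" ;;
        organization_on_hold)
            echo "organization is disabled; see appeal_url if present" ;;
        file_expired)
            echo "file content is no longer available" ;;
        *)
            # No endpoint-specific code: treat it as a general HTTP error.
            echo "unrecognized error" ;;
    esac
}

# Illustrative body; a real response may carry additional fields.
echo '{"error":{"details":{"error_code":"file_expired"}}}' | describe_download_error
# prints: file content is no longer available
```

The `sed` pattern avoids extra dependencies but is not a JSON parser. Where `jq` is available, `jq -r '.error.details.error_code'` is the sturdier choice.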

## Example

```bash
# "downloaded-file" is a placeholder name for the local copy.
curl "https://api.anthropic.com/v1/files/$FILE_ID/content" \
    -H 'anthropic-version: 2026-10-21' \
    -H "Authorization: Bearer $ANTHROPIC_API_KEY" \
    --output downloaded-file
```
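
By default, curl writes the body of an HTTP error response just as it writes file content, so a saved download can turn out to hold an error message. This sketch keeps the result only when the request succeeds. The function `download_file` is hypothetical, and treating status 200 as the only success status is an assumption.

```bash
# Hypothetical helper, not part of any SDK or CLI.
# Usage: download_file FILE_ID OUTPUT_PATH
download_file() {
    local tmp http_status
    tmp=$(mktemp) || return 1

    # The body goes to the temporary file; stdout carries only the status code.
    if ! http_status=$(curl --silent --show-error \
        "https://api.anthropic.com/v1/files/$1/content" \
        -H 'anthropic-version: 2026-10-21' \
        -H "Authorization: Bearer $ANTHROPIC_API_KEY" \
        --output "$tmp" --write-out '%{http_code}'); then
        # Transport failure, such as an interrupted transfer: discard partial data.
        rm -f "$tmp"
        return 1
    fi

    # Assumption: a successful download returns status 200.
    if [ "$http_status" != "200" ]; then
        cat "$tmp" >&2   # show the error body
        rm -f "$tmp"
        return 1
    fi

    mv "$tmp" "$2"
}
```

For example, `download_file "$FILE_ID" result.bin` leaves `result.bin` untouched on failure and returns a nonzero exit status.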

## Example (Claude Platform on AWS)

```bash
# "downloaded-file" is a placeholder name for the local copy.
curl "https://aws-external-anthropic.$AWS_REGION.api.aws/v1/files/$FILE_ID/content" \
    -H 'anthropic-version: 2026-10-21' \
    --aws-sigv4 "aws:amz:$AWS_REGION:aws-external-anthropic" \
    --user "$AWS_ACCESS_KEY_ID:$AWS_SECRET_ACCESS_KEY" \
    -H "x-amz-security-token: $AWS_SESSION_TOKEN" \
    -H "anthropic-workspace-id: $ANTHROPIC_AWS_WORKSPACE_ID" \
    --output downloaded-file
```

## Example (Google Cloud, Anthropic managed)

```bash
# "downloaded-file" is a placeholder name for the local copy.
curl "https://claude.googleapis.com/v1/projects/$ANTHROPIC_GOOGLE_CLOUD_PROJECT/locations/global/workspaces/$ANTHROPIC_GOOGLE_CLOUD_WORKSPACE_ID/invoke/v1/files/$FILE_ID/content" \
    -H 'anthropic-version: 2026-10-21' \
    -H "Authorization: Bearer $(gcloud auth application-default print-access-token)" \
    --output downloaded-file
```

## Example (Microsoft Foundry)

```bash
# "downloaded-file" is a placeholder name for the local copy.
curl "https://$ANTHROPIC_FOUNDRY_RESOURCE.services.ai.azure.com/anthropic/v1/files/$FILE_ID/content" \
    -H 'anthropic-version: 2026-10-21' \
    -H "api-key: $ANTHROPIC_FOUNDRY_API_KEY" \
    --output downloaded-file
```