---
title: Download Plugin Version Archive
url: https://platform.claude.com/docs/en/api/beta/organization/plugins/versions/download
---

# Download Plugin Version Archive

**GET** `/v1/organizations/plugins/{plugin_id}/versions/{version}/content`

Download one version's `.zip` archive, exactly as stored. Downloads of Plugins from
members' personal plugin marketplaces can be recorded on the Compliance API activity
feed.

The response body is the archive (`Content-Type: application/zip`), sent as an
attachment whose filename is derived from the Plugin's name. That filename is not
unique, so name saved files after the IDs in the request path instead.
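A minimal sketch of such a naming scheme. The `archive_filename` helper, the `--` separator, and the IDs are hypothetical; any scheme that includes both IDs should work equally well.

```bash
# Hypothetical helper: build a local filename from the two path IDs.
# The "--" separator is an arbitrary choice.
archive_filename() {
  printf '%s--%s.zip\n' "$1" "$2"
}

# Placeholder IDs, not real ones.
archive_filename plugin_example pluginver_example
# prints plugin_example--pluginver_example.zip
```

Pass the result to curl's `-o` option rather than using `-O -J`, which takes the name from the response's `Content-Disposition` header and can therefore collide across versions.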

**Accepted credentials:** an Admin API key with the `read:plugins` or `read:org_audit` scope, or a Compliance Access Key with the `read:compliance_org_data` scope. The `read:compliance_org_data` scope is accepted only while the Compliance API is enabled.

Every read scope above (`read:plugins`, `read:org_audit`, and
`read:compliance_org_data`) can download the files of plugins in members' personal
marketplaces, including files that claude.ai's admin settings do not show. A
`read:org_audit` or `read:compliance_org_data` key created for all of your parent
organization's linked organizations can do this in any organization under that parent
that has access to this API, by passing `organization_id`.

The Compliance API activity feed can record such a download as a
`claude_plugin_archive_accessed` event, which identifies the key, the plugin, the
version, and the member. It does so only while activity events are captured for the
plugin's organization, and even then a record is not guaranteed. The files are served
whether or not the download is recorded. Downloads of organization-owned plugins are
not recorded.
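The recording rules can be sketched as a small decision function. The `recording_outlook` helper and its argument values (`personal`, `organization`, `yes`, `no`) are hypothetical labels for this illustration, not API fields.

```bash
# Hypothetical helper; the argument values are illustrative labels, not API fields.
#   $1: who owns the plugin ("personal" marketplace or "organization")
#   $2: whether activity events are captured for the plugin's organization ("yes" or "no")
recording_outlook() {
  case "$1:$2" in
    organization:*) echo "not recorded" ;;    # regardless of event capture
    personal:no)    echo "not recorded" ;;    # events are not being captured
    personal:yes)   echo "may be recorded" ;; # possible, but not guaranteed
    *) echo "unknown combination: $1 $2" >&2; return 2 ;;
  esac
}

recording_outlook personal yes
# prints may be recorded
```

No branch guarantees a record, so the absence of a `claude_plugin_archive_accessed` event does not show that no download took place.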

**Rate limit:** 300 requests per minute for the organization the key was created in (or for the parent organization, if the key has no organization of its own). The limit is shared by all Plugins API `GET` and validation requests.
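A limit of 300 requests per minute works out to one request every 0.2 seconds. One simple way to stay under it is a fixed delay between sequential downloads, sketched here. The helpers and IDs are hypothetical, the 150-per-minute budget is an arbitrary choice that leaves room for other callers sharing the limit, and the sketch assumes a `sleep` that accepts fractional seconds.

```bash
# Hypothetical helper: seconds to wait between requests for a per-minute budget.
# Rounds up to the next millisecond so the budget is never exceeded.
pace_seconds() {
  ms=$(( (60000 + $1 - 1) / $1 ))
  printf '%d.%03d\n' $(( ms / 1000 )) $(( ms % 1000 ))
}

# Hypothetical helper: run a command once per version ID read from stdin,
# sleeping after each run. Assumes sleep accepts fractional seconds.
run_paced() {
  delay=$(pace_seconds "$1")
  shift
  while read -r version; do
    "$@" "$version" </dev/null
    sleep "$delay"
  done
}

pace_seconds 300
# prints 0.200

# Placeholder IDs; echo stands in for the real download command.
printf '%s\n' pluginver_a pluginver_b | run_paced 150 echo "would download"
```

A fixed delay paces only this one process. Parallel workers would need to split the budget among themselves.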

The `anthropic-beta: ce-plugins-2026-09-01` header is accepted but not required. A request that omits it must send the `anthropic-version` header. The Plugins API is available to Claude Enterprise organizations only. It is not available to Claude Platform (Claude Console) organizations or to organizations with HIPAA readiness enabled.
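The header rule can be checked on the client before sending a request. This sketch assumes that either header alone is enough and that headers are written in lowercase `name: value` form; the `check_headers` helper is hypothetical.

```bash
# Hypothetical helper: succeed if the arguments include the Plugins beta header
# or a non-empty anthropic-version header.
# Assumes lowercase "name: value" strings and that either header alone suffices.
check_headers() {
  for header in "$@"; do
    case "$header" in
      'anthropic-beta: '*ce-plugins-2026-09-01* | 'anthropic-version: '?*) return 0 ;;
    esac
  done
  echo 'missing anthropic-version (or the ce-plugins-2026-09-01 beta header)' >&2
  return 1
}

check_headers 'anthropic-version: 2026-10-21' && echo ok
# prints ok
```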

## Path parameters

- `plugin_id: string`

  ID of the Plugin (prefixed `plugin_`).

- `version: string`

  ID of the Plugin Version (prefixed `pluginver_`). `latest` is not accepted here.
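A minimal sketch that checks both prefixes before building the request path, which also rejects `latest`. The `content_path` helper and the IDs are hypothetical, and only the documented prefixes are checked, not the format of the rest of each ID.

```bash
# Hypothetical helper: validate the ID prefixes, then print the request path.
content_path() {
  case "$1" in
    plugin_?*) ;;
    *) echo "plugin_id must start with plugin_: $1" >&2; return 1 ;;
  esac
  case "$2" in
    pluginver_?*) ;;
    # "latest" has no pluginver_ prefix, so it lands here too.
    *) echo "version must start with pluginver_: $2" >&2; return 1 ;;
  esac
  printf '/v1/organizations/plugins/%s/versions/%s/content\n' "$1" "$2"
}

# Placeholder IDs, not real ones.
content_path plugin_example pluginver_example
# prints /v1/organizations/plugins/plugin_example/versions/pluginver_example/content
```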

## Query parameters

- `organization_id: optional string`

  The organization to read, given as its UUID or its `org_`-prefixed ID. A value in neither form returns a 400.

  A `read:org_audit` or `read:compliance_org_data` key created for all of a parent organization's linked organizations can pass a child organization of that parent to read it instead of the organization the key was created in. An organization that is not a child of the key's parent, or where the Plugins API is not available, returns a 404.

  Any other key may pass only its own organization's ID; another organization returns a 404. A key with no organization of its own must always pass `organization_id`.
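A sketch of adding `organization_id` to the URL only when one is given, rejecting values in neither accepted form before they reach the API. The `content_url` helper and the IDs are hypothetical.

```bash
# Hypothetical helper: print the download URL.
#   $1: plugin ID, $2: version ID, $3: optional organization UUID or org_ ID
content_url() {
  url="https://api.anthropic.com/v1/organizations/plugins/$1/versions/$2/content"
  org="${3:-}"
  if [ -z "$org" ]; then
    printf '%s\n' "$url"
    return 0
  fi
  uuid='[0-9a-fA-F]{8}(-[0-9a-fA-F]{4}){3}-[0-9a-fA-F]{12}'
  if printf '%s\n' "$org" | grep -Eq "^(org_.+|$uuid)\$"; then
    printf '%s?organization_id=%s\n' "$url" "$org"
  else
    echo "organization_id must be a UUID or an org_ ID: $org" >&2
    return 1
  fi
}

# Placeholder IDs, not real ones.
content_url plugin_example pluginver_example org_example
```

This catches only the malformed-value case. Whether the key may read that organization is decided by the server.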

## Headers

- `"anthropic-version": optional string`

  The version of the Claude API you want to use. Required for this endpoint unless the request sends the `anthropic-beta: ce-plugins-2026-09-01` header.

  Read more about [versioning and our version history](https://platform.claude.com/docs/en/api/versioning?sdk=http).

- `"anthropic-beta": optional array of AnthropicBeta`

  Optional header to specify the beta version(s) you want to use.

  - `string`

  - `"computer-use-2024-10-22"`

  - `"computer-use-2025-01-24"`

  - `"output-128k-2025-02-19"`

  - `"mcp-client-2025-04-04"`

  - `"mcp-client-2025-11-20"`

  - `"dev-full-thinking-2025-05-14"`

  - `"interleaved-thinking-2025-05-14"`

  - `"code-execution-2025-05-22"`

  - `"context-1m-2025-08-07"`

  - `"context-management-2025-06-27"`

  - `"model-context-window-exceeded-2025-08-26"`

  - `"fast-mode-2026-02-01"`

  - `"output-300k-2026-03-24"`

  - `"user-profiles-2026-03-24"`

  - `"user-profiles-2026-08-18"`

  - `"user-profiles-2026-09-04"`

  - `"advisor-tool-2026-03-01"`

  - `"managed-agents-2026-04-01"`

  - `"dreaming-2026-04-21"`

  - `"thinking-token-count-2026-05-13"`

  - `"server-side-fallback-2026-06-01"`

  - `"server-side-fallback-2026-07-01"`

  - `"fallback-credit-2026-06-01"`

  - `"fallback-credit-2026-07-01"`

  - `"agent-memory-2026-07-22"`

  - `"mid-conversation-tool-changes-2026-07-01"`

  - `"compact-2026-01-12"`

  - `"computer-use-2025-11-24"`

  - `"mcp-tunnels-2026-06-22"`

  - `"structured-outputs-2025-11-13"`

  - `"task-budgets-2026-03-13"`

  - `"thinking-display-updates-2026-08-18"`

  - `"mid-conversation-output-config-2026-07-01"`

  - `"thinking-binding-controls-2026-08-01"`

  - `"mid-conversation-system-clear-at-2026-08-21"`

  - `"compact-2026-09-04"`

  - `"inline-tools-2026-09-15"`

  - `"mcp-client-2026-09-15"`

  - `"ce-plugins-2026-09-01"`

  - `"spend-limit-reads-2026-09-26"`

  - `"telemetry-destinations-2026-08-11"`

  - `"webhooks-2026-10-07"`

  - `"admin-user-sign-out-2026-10-08"`

  - `"message-threads-2026-08-12"`

  - `"analytics-usage-cost-2026-08-24"`

  - `"experimental-claude-tag-2026-10-21"`

  - `"admin-ip-allowlist-2026-10-22"`

  - `"ce-claude-code-managed-settings-2026-10-06"`

  - `"ce-connectors-2026-09-16"`

  - `"ce-project-tags-2026-10-09"`

  - `"efs-2026-10-01"`

  - `"google-managed-data-controls-2026-09-01"`

  - `"mcp-client-2026-11-21"`

  - `"platform-efs-attestation-2026-11-05"`

  - `"resumption-2026-10-08"`

  - `"thinking-display-titles-2026-12-01"`

  - `"user-profiles-billing-2026-10-01"`

## Errors

In addition to the codes below, this method, like any other, can return the general [HTTP errors](https://platform.claude.com/docs/en/api/errors?sdk=http).

Each code below is the value of `error.details.error_code` in the response body.

- `cmek_key_disabled` (HTTP status 400)

  The workspace's customer-managed encryption key is disabled or revoked. Re-enable the key, then retry.

- `cmek_key_network_blocked` (HTTP status 400)

  The key management service's network access controls blocked the request to the workspace's customer-managed encryption key. The key itself may be healthy.

- `sandbox_egress_restricted` (HTTP status 403)

  The request came from a Claude sandbox with restricted network access, and such a sandbox is not allowed to make this request. Send it from outside the sandbox, or from a sandbox with unrestricted network access.
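One way to branch on these codes in a script is sketched here. Both helpers are hypothetical, the sample body is trimmed to the one documented field rather than copied from a real response, and the `sed` extraction assumes the `error_code` key and its value sit on the same line.

```bash
# Hypothetical helper: print the first "error_code" string found in JSON on stdin.
# Simple text match, not a full JSON parser.
error_code() {
  sed -n 's/.*"error_code"[[:space:]]*:[[:space:]]*"\([^"]*\)".*/\1/p' | head -n 1
}

# Hypothetical helper: map a code to a short next step.
suggest_action() {
  case "$1" in
    cmek_key_disabled)         echo "re-enable the key, then retry" ;;
    cmek_key_network_blocked)  echo "check the key management service's network access controls" ;;
    sandbox_egress_restricted) echo "send the request from outside the restricted sandbox" ;;
    *)                         echo "see the general HTTP errors" ;;
  esac
}

# Illustrative body, trimmed to the documented field.
body='{"error":{"details":{"error_code":"cmek_key_disabled"}}}'
suggest_action "$(printf '%s\n' "$body" | error_code)"
# prints re-enable the key, then retry
```

Both `cmek_` codes share HTTP status 400, so the status alone cannot tell them apart. Where `jq` is available, `jq -r '.error.details.error_code'` is a sturdier way to read the field.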

## Example

```bash
curl https://api.anthropic.com/v1/organizations/plugins/$PLUGIN_ID/versions/$VERSION/content \
    -H 'anthropic-version: 2026-10-21' \
    -H "Authorization: Bearer $ANTHROPIC_API_KEY"
```
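For scripted use, a sketch that writes to a temporary file and keeps it only if the response looks like an archive, so a JSON error body is never saved as a `.zip`. The `download_archive` helper, the `.part` suffix, and the output name are hypothetical.

```bash
# Hypothetical helper: download one version and print the saved filename.
#   $1: plugin ID, $2: version ID. Reads ANTHROPIC_API_KEY from the environment.
download_archive() {
  out="$1--$2.zip"
  tmp="$out.part"

  # Write the body to the temporary file and capture the HTTP status code.
  http_code=$(curl --silent --show-error --output "$tmp" --write-out '%{http_code}' \
    -H 'anthropic-version: 2026-10-21' \
    -H "Authorization: Bearer $ANTHROPIC_API_KEY" \
    "https://api.anthropic.com/v1/organizations/plugins/$1/versions/$2/content") \
    || { rm -f "$tmp"; return 1; }

  # On an HTTP error status, show the error body and discard it.
  if [ "$http_code" -ge 400 ]; then
    echo "HTTP $http_code" >&2
    if [ -f "$tmp" ]; then cat "$tmp" >&2; fi
    rm -f "$tmp"
    return 1
  fi

  # Cheap sanity check: ZIP record signatures begin with the bytes "PK".
  if [ "$(head -c 2 "$tmp")" != PK ]; then
    echo "response does not look like a zip archive" >&2
    rm -f "$tmp"
    return 1
  fi

  mv "$tmp" "$out" && printf '%s\n' "$out"
}
```

Call it as `download_archive "$PLUGIN_ID" "$VERSION"`. It reads the status code instead of using `--fail` so that the error body, including `error.details.error_code`, still reaches standard error.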