---
title: Download Skill Version Content
url: https://platform.claude.com/docs/en/api/beta/skills/versions/download
---

# Download Skill Version Content

**GET** `/v1/skills/{skill_id}/versions/{version}/content`

Download a skill version's content as a zip archive.

## Path parameters

- `skill_id: string`

  Unique identifier for the skill.

  The format and length of IDs may change over time.

- `version: string`

  Version ID of the skill version to download.

  If the request carries the `skills-2025-10-02` beta header, pass the version's Unix epoch timestamp instead of its version ID (e.g., `1759178010641129`).
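
A timestamp-style version is hard to read at a glance. The following minimal sketch converts one to a UTC date, assuming the value counts microseconds since the Unix epoch; that unit is inferred from the 16-digit example above and is not stated by the API. The `version_to_utc` helper is hypothetical.

```bash
# Hypothetical helper: print a timestamp-style version as a UTC date.
# Assumption: the value counts microseconds since the Unix epoch.
version_to_utc() {
  # Integer division drops the sub-second part.
  seconds=$(( $1 / 1000000 ))
  # Try GNU date (-d @SECONDS) first, then fall back to BSD date (-r SECONDS).
  date -u -d "@$seconds" +%Y-%m-%dT%H:%M:%SZ 2>/dev/null ||
    date -u -r "$seconds" +%Y-%m-%dT%H:%M:%SZ
}

version_to_utc 1759178010641129  # prints 2025-09-29T20:33:30Z
```

The conversion is for display only; the request path should contain the full, unmodified value.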

## Headers

- `"anthropic-version": optional string`

  The version of the Claude API you want to use.

  For details, see [versioning and version history](https://platform.claude.com/docs/en/api/versioning?sdk=http).

- `"anthropic-beta": optional array of AnthropicBeta`

  Optional header specifying the beta version(s) you want to use. Each entry is a `string`, such as one of the values listed here.

  - `string`

  - `"computer-use-2024-10-22"`

  - `"computer-use-2025-01-24"`

  - `"output-128k-2025-02-19"`

  - `"mcp-client-2025-04-04"`

  - `"mcp-client-2025-11-20"`

  - `"dev-full-thinking-2025-05-14"`

  - `"interleaved-thinking-2025-05-14"`

  - `"code-execution-2025-05-22"`

  - `"context-1m-2025-08-07"`

  - `"context-management-2025-06-27"`

  - `"model-context-window-exceeded-2025-08-26"`

  - `"fast-mode-2026-02-01"`

  - `"output-300k-2026-03-24"`

  - `"user-profiles-2026-03-24"`

  - `"user-profiles-2026-08-18"`

  - `"user-profiles-2026-09-04"`

  - `"advisor-tool-2026-03-01"`

  - `"managed-agents-2026-04-01"`

  - `"dreaming-2026-04-21"`

  - `"thinking-token-count-2026-05-13"`

  - `"server-side-fallback-2026-06-01"`

  - `"server-side-fallback-2026-07-01"`

  - `"fallback-credit-2026-06-01"`

  - `"fallback-credit-2026-07-01"`

  - `"agent-memory-2026-07-22"`

  - `"mid-conversation-tool-changes-2026-07-01"`

  - `"compact-2026-01-12"`

  - `"computer-use-2025-11-24"`

  - `"mcp-tunnels-2026-06-22"`

  - `"structured-outputs-2025-11-13"`

  - `"task-budgets-2026-03-13"`

  - `"thinking-display-updates-2026-08-18"`

  - `"mid-conversation-output-config-2026-07-01"`

  - `"thinking-binding-controls-2026-08-01"`

  - `"mid-conversation-system-clear-at-2026-08-21"`

  - `"compact-2026-09-04"`

  - `"inline-tools-2026-09-15"`

  - `"mcp-client-2026-09-15"`

  - `"ce-plugins-2026-09-01"`

  - `"spend-limit-reads-2026-09-26"`

  - `"telemetry-destinations-2026-08-11"`

  - `"webhooks-2026-10-07"`

  - `"admin-user-sign-out-2026-10-08"`

  - `"message-threads-2026-08-12"`

  - `"analytics-usage-cost-2026-08-24"`

  - `"experimental-claude-tag-2026-10-21"`

  - `"admin-ip-allowlist-2026-10-22"`

  - `"ce-claude-code-managed-settings-2026-10-06"`

  - `"ce-connectors-2026-09-16"`

  - `"ce-project-tags-2026-10-09"`

  - `"efs-2026-10-01"`

  - `"google-managed-data-controls-2026-09-01"`

  - `"mcp-client-2026-11-21"`

  - `"platform-efs-attestation-2026-11-05"`

  - `"resumption-2026-10-08"`

  - `"thinking-display-titles-2026-12-01"`

  - `"user-profiles-billing-2026-10-01"`

- `"anthropic-workspace-id": optional string`

  Optional header to select the Workspace for this request. The value is a Workspace ID (for example, `wrkspc_011CZkZaBF1tNoB5wlCeusgy`).

  Needed only for credentials that can act on more than one Workspace. A credential that belongs to a specific Workspace may omit the header; if the header is sent, its value must match that Workspace's ID.
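
One way to assemble these optional headers is sketched here. It assumes that multiple beta values can be sent as a single comma-separated `anthropic-beta` header. The `print_headers` helper is hypothetical, and the two beta values are chosen only to illustrate the join.

```bash
# Hypothetical helper: print request headers, one per line.
# Usage: print_headers WORKSPACE_ID [BETA...]  (pass "" to omit the Workspace)
print_headers() {
  workspace_id=$1
  shift
  printf '%s\n' 'anthropic-version: 2026-10-21'
  if [ "$#" -gt 0 ]; then
    # Assumption: beta values are joined with commas in one header.
    # The subshell keeps the IFS change from leaking to the caller.
    (IFS=','; printf '%s\n' "anthropic-beta: $*")
  fi
  if [ -n "$workspace_id" ]; then
    printf '%s\n' "anthropic-workspace-id: $workspace_id"
  fi
}

print_headers wrkspc_011CZkZaBF1tNoB5wlCeusgy skills-2025-10-02 code-execution-2025-05-22
```

With curl 7.55.0 or later, the output can be saved to a file (for example, a hypothetical `headers.txt`) and passed as `-H @headers.txt`.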

## Example

```bash
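# The response is a binary zip archive, so write it to a file (skill.zip is an arbitrary name).
curl "https://api.anthropic.com/v1/skills/$SKILL_ID/versions/$VERSION/content" \
    -H 'anthropic-version: 2026-10-21' \
    -H "Authorization: Bearer $ANTHROPIC_API_KEY" \
    --output skill.zip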
```
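
By default, curl exits successfully and saves the response body even when the server returns an HTTP error, so an error message can end up in a file named like an archive. This minimal sketch wraps the same request with two safeguards: `--fail`, and a check for the `PK` bytes that begin a standard zip file. The `is_zip` and `download_skill_version` helpers are hypothetical.

```bash
# Hypothetical helper: succeed if the file starts with the zip signature bytes "PK".
is_zip() {
  [ "$(head -c 2 "$1")" = "PK" ]
}

# Hypothetical helper. Usage: download_skill_version SKILL_ID VERSION DEST
download_skill_version() {
  skill_id=$1
  version=$2
  dest=$3
  # --fail makes curl exit non-zero on HTTP status 400 or above.
  curl --fail --silent --show-error \
      "https://api.anthropic.com/v1/skills/$skill_id/versions/$version/content" \
      -H 'anthropic-version: 2026-10-21' \
      -H "Authorization: Bearer $ANTHROPIC_API_KEY" \
      --output "$dest" || return 1
  # Reject a response that does not look like a zip archive.
  if ! is_zip "$dest"; then
    echo "not a zip archive: $dest" >&2
    return 1
  fi
}
```

For example, `download_skill_version "$SKILL_ID" "$VERSION" skill.zip && unzip skill.zip -d skill` extracts the content only after both checks pass. The signature check is a quick sanity test; `unzip -t skill.zip` verifies the archive more thoroughly.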

## Example (Claude Platform on AWS)

```bash
# Sign the request with AWS SigV4 and write the zip archive to a file (skill.zip is an arbitrary name).
curl "https://aws-external-anthropic.$AWS_REGION.api.aws/v1/skills/$SKILL_ID/versions/$VERSION/content" \
    -H 'anthropic-version: 2026-10-21' \
    --aws-sigv4 "aws:amz:$AWS_REGION:aws-external-anthropic" \
    --user "$AWS_ACCESS_KEY_ID:$AWS_SECRET_ACCESS_KEY" \
    -H "x-amz-security-token: $AWS_SESSION_TOKEN" \
    -H "anthropic-workspace-id: $ANTHROPIC_AWS_WORKSPACE_ID" \
    --output skill.zip
```
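
In AWS SigV4, the `x-amz-security-token` header accompanies temporary credentials. The following sketch sends the header with the value of `AWS_SESSION_TOKEN`, as the example above does, and saves the zip archive to a file. The `aws_download` helper is hypothetical.

```bash
# Hypothetical helper. Usage: aws_download SKILL_ID VERSION DEST
aws_download() {
  url="https://aws-external-anthropic.$AWS_REGION.api.aws/v1/skills/$1/versions/$2/content"
  dest=$3
  # Reuse the positional parameters as the curl argument list.
  set -- -H 'anthropic-version: 2026-10-21' \
      --aws-sigv4 "aws:amz:$AWS_REGION:aws-external-anthropic" \
      --user "$AWS_ACCESS_KEY_ID:$AWS_SECRET_ACCESS_KEY" \
      -H "x-amz-security-token: $AWS_SESSION_TOKEN" \
      -H "anthropic-workspace-id: $ANTHROPIC_AWS_WORKSPACE_ID"
  curl --fail "$url" "$@" --output "$dest"
}
```

The `--aws-sigv4` option requires curl 7.75.0 or later.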

## Example (Google Cloud, Anthropic managed)

```bash
# Authenticate with Application Default Credentials and write the zip archive to a file (skill.zip is an arbitrary name).
curl "https://claude.googleapis.com/v1/projects/$ANTHROPIC_GOOGLE_CLOUD_PROJECT/locations/global/workspaces/$ANTHROPIC_GOOGLE_CLOUD_WORKSPACE_ID/invoke/v1/skills/$SKILL_ID/versions/$VERSION/content" \
    -H 'anthropic-version: 2026-10-21' \
    -H "Authorization: Bearer $(gcloud auth application-default print-access-token)" \
    --output skill.zip
```

## Example (Microsoft Foundry)

```bash
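# Authenticate with the Foundry API key and write the zip archive to a file (skill.zip is an arbitrary name).
curl "https://$ANTHROPIC_FOUNDRY_RESOURCE.services.ai.azure.com/anthropic/v1/skills/$SKILL_ID/versions/$VERSION/content" \
    -H 'anthropic-version: 2026-10-21' \
    -H "api-key: $ANTHROPIC_FOUNDRY_API_KEY" \
    --output skill.zip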
```
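
All four examples share the `/v1/skills/{skill_id}/versions/{version}/content` path and differ in base URL and authentication. As a minimal sketch, a script that targets several platforms could select the base URL in one place. The `content_url` helper, its platform labels, and the `my_skill` and `my_version` values are hypothetical; the base URLs come from the examples above.

```bash
# Hypothetical helper. Usage: content_url PLATFORM SKILL_ID VERSION
# The platform labels (anthropic, aws, gcp, foundry) are arbitrary names.
content_url() {
  case $1 in
    anthropic) base="https://api.anthropic.com" ;;
    aws)       base="https://aws-external-anthropic.$AWS_REGION.api.aws" ;;
    gcp)       base="https://claude.googleapis.com/v1/projects/$ANTHROPIC_GOOGLE_CLOUD_PROJECT/locations/global/workspaces/$ANTHROPIC_GOOGLE_CLOUD_WORKSPACE_ID/invoke" ;;
    foundry)   base="https://$ANTHROPIC_FOUNDRY_RESOURCE.services.ai.azure.com/anthropic" ;;
    *)         echo "unknown platform: $1" >&2; return 1 ;;
  esac
  # Append the endpoint path shared by every platform.
  printf '%s/v1/skills/%s/versions/%s/content\n' "$base" "$2" "$3"
}

# my_skill and my_version are placeholder values.
content_url anthropic my_skill my_version
# prints https://api.anthropic.com/v1/skills/my_skill/versions/my_version/content
```

The helper builds only the URL; each platform still needs its own authentication options.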