---
title: Dreams
url: https://platform.claude.com/docs/en/api/beta/dreams
---

# Dreams

## Create a Dream

**POST** `/v1/dreams`

Start an asynchronous job that uses past sessions to produce a reorganized version of a memory store. The request returns the dream, which you poll for the result.

By default, the dream writes its result to a new memory store and doesn't change the input memory store. The response has `status` set to `pending` and an empty `outputs` array. Poll the dream until `status` is `completed`, `failed`, or `canceled`.

See the [Dreams guide](https://platform.claude.com/docs/en/managed-agents/dreams?sdk=http#create-a-dream) to learn more about creating dreams.

### Headers

- `"anthropic-version": optional string`

  The version of the Claude API you want to use.

  Read more about [versioning and our version history](https://platform.claude.com/docs/en/api/versioning?sdk=http).

- `"anthropic-beta": optional array of AnthropicBeta`

  This endpoint is in beta: requests must send `dreaming-2026-04-21` in this header.

  - `string`

  - `"computer-use-2024-10-22"`

  - `"computer-use-2025-01-24"`

  - `"output-128k-2025-02-19"`

  - `"mcp-client-2025-04-04"`

  - `"mcp-client-2025-11-20"`

  - `"dev-full-thinking-2025-05-14"`

  - `"interleaved-thinking-2025-05-14"`

  - `"code-execution-2025-05-22"`

  - `"context-1m-2025-08-07"`

  - `"context-management-2025-06-27"`

  - `"model-context-window-exceeded-2025-08-26"`

  - `"fast-mode-2026-02-01"`

  - `"output-300k-2026-03-24"`

  - `"user-profiles-2026-03-24"`

  - `"user-profiles-2026-08-18"`

  - `"user-profiles-2026-09-04"`

  - `"advisor-tool-2026-03-01"`

  - `"managed-agents-2026-04-01"`

  - `"dreaming-2026-04-21"`

  - `"thinking-token-count-2026-05-13"`

  - `"server-side-fallback-2026-06-01"`

  - `"server-side-fallback-2026-07-01"`

  - `"fallback-credit-2026-06-01"`

  - `"fallback-credit-2026-07-01"`

  - `"agent-memory-2026-07-22"`

  - `"mid-conversation-tool-changes-2026-07-01"`

  - `"compact-2026-01-12"`

  - `"computer-use-2025-11-24"`

  - `"mcp-tunnels-2026-06-22"`

  - `"structured-outputs-2025-11-13"`

  - `"task-budgets-2026-03-13"`

  - `"thinking-display-updates-2026-08-18"`

  - `"mid-conversation-output-config-2026-07-01"`

  - `"thinking-binding-controls-2026-08-01"`

  - `"mid-conversation-system-clear-at-2026-08-21"`

  - `"compact-2026-09-04"`

  - `"inline-tools-2026-09-15"`

  - `"mcp-client-2026-09-15"`

  - `"ce-plugins-2026-09-01"`

  - `"spend-limit-reads-2026-09-26"`

  - `"telemetry-destinations-2026-08-11"`

  - `"webhooks-2026-10-07"`

  - `"admin-user-sign-out-2026-10-08"`

  - `"message-threads-2026-08-12"`

  - `"analytics-usage-cost-2026-08-24"`

  - `"experimental-claude-tag-2026-10-21"`

  - `"admin-ip-allowlist-2026-10-22"`

  - `"ce-claude-code-managed-settings-2026-10-06"`

  - `"ce-connectors-2026-09-16"`

  - `"ce-project-tags-2026-10-09"`

  - `"efs-2026-10-01"`

  - `"google-managed-data-controls-2026-09-01"`

  - `"mcp-client-2026-11-21"`

  - `"platform-efs-attestation-2026-11-05"`

  - `"resumption-2026-10-08"`

  - `"thinking-display-titles-2026-12-01"`

  - `"user-profiles-billing-2026-10-01"`

- `"anthropic-workspace-id": optional string`

  Optional header to select the Workspace for this request. The value is a Workspace ID (for example, `wrkspc_011CZkZaBF1tNoB5wlCeusgy`).

  This header is needed only for credentials that can act on more than one Workspace. A credential that belongs to a specific Workspace may omit it; if sent, it must match that Workspace.
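
The headers above repeat on every Dreams request, so one option is to wrap them in a small function. This is a minimal sketch: the function name `dreams_curl` and the variable `ANTHROPIC_WORKSPACE_ID` are hypothetical, and the version value and `Authorization` header are copied from the examples on this page.

```bash
# Hypothetical helper: run curl with the headers a Dreams request uses.
# Assumes ANTHROPIC_API_KEY is set.
dreams_curl() {
  # ANTHROPIC_WORKSPACE_ID is a hypothetical variable name. Send the
  # workspace header only when it has a value.
  if [ -n "${ANTHROPIC_WORKSPACE_ID:-}" ]; then
    set -- -H "anthropic-workspace-id: $ANTHROPIC_WORKSPACE_ID" "$@"
  fi
  curl -H 'anthropic-version: 2026-10-21' \
      -H 'anthropic-beta: dreaming-2026-04-21' \
      -H "Authorization: Bearer $ANTHROPIC_API_KEY" \
      "$@"
}
```

For example, `dreams_curl https://api.anthropic.com/v1/dreams` passes the URL to curl after the shared headers.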

### Body parameters

- `inputs: array of BetaDreamInput`

  The memory store and sessions for the dream to read, as exactly one `memory_store` entry and exactly one `sessions` entry.

  - `BetaDreamMemoryStoreInput object`

    The memory store that a dream reads, given as an entry in `inputs`.

    With `output_behavior` set to `update_existing`, the dream writes its result into this memory store. Otherwise the dream doesn't change it.

    - `type: "memory_store"`

    - `memory_store_id: string`

      The ID of the memory store for the dream to read (`memstore_...`).

      The memory store must be in the same workspace as the dream and must not be archived.

      minLength: 1

  - `BetaDreamSessionsInput object`

    The sessions that a dream reads, given as an entry in `inputs`.

    - `type: "sessions"`

    - `session_ids: array of string`

      The IDs of the sessions whose transcripts the dream reads (`sesn_...`).

      Give 1 to 100 IDs, with no duplicates. Each session must be in the same workspace as the dream. Responses list the IDs in sorted order.

- `model: string or BetaDreamModelConfigParam`

  The model that runs the dream, given as a model ID or as an object with `id` and `speed`.

  In the object form, `speed` can only be `standard`.

  The [Availability section of the Dreams guide](https://platform.claude.com/docs/en/managed-agents/dreams?sdk=http#feature-availability) lists the supported models.

  - `string`

  - `BetaDreamModelConfigParam object`

    The object form of `model` in a request to create a dream.

    - `id: string`

      The ID of the model to run the dream with.

      The ID can be 1 to 256 characters long.

      The [Availability section of the Dreams guide](https://platform.claude.com/docs/en/managed-agents/dreams?sdk=http#feature-availability) lists the supported models.

      minLength: 1, maxLength: 256

    - `speed: optional "standard" or "fast" or null`

      How fast the model generates output for the dream. Defaults to `standard`.

      Dreams accept only `standard`.

      - `"standard"`

      - `"fast"`

- `instructions: optional string or null`

  Guidance that steers how the dream reads the sessions and organizes the output memory store, from 1 to 4,096 characters.

  See the [Dreams guide](https://platform.claude.com/docs/en/managed-agents/dreams?sdk=http#steer-with-instructions) for what kinds of instructions work well.

  minLength: 1, maxLength: 4096

- `output_behavior: optional BetaOutputBehavior`

  Which memory store a dream writes its result to. Defaults to `create_new` when left out of a create request.

  - `BetaOutputBehaviorCreateNew object`

    Write the result to a new memory store that starts as a copy of the input memory store. This is the default.

    The new memory store is in the same workspace as the dream. The dream doesn't change the input memory store.

    - `type: "create_new"`

  - `BetaOutputBehaviorUpdateExisting object`

    Write the result into the input memory store instead of a new memory store.

    The credential must be allowed to write memory stores, or the request returns a 403 error. If another `update_existing` dream on the same memory store hasn't fully stopped, the request returns a 409 error.

    - `type: "update_existing"`

    - `memory_store_id: string`

      The ID of the memory store for the dream to write its result to (`memstore_...`). It must be the memory store in the `memory_store` entry of `inputs`.

      minLength: 1
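
The rules above can be checked before a request is sent. This sketch builds a body with one `memory_store` entry and one `sessions` entry, and rejects session lists that are empty, longer than 100 IDs, or contain duplicates. The function name `dream_body` and all IDs in the usage line are hypothetical, and the sketch assumes that IDs contain no characters that need JSON escaping.

```bash
# Hypothetical helper: print a create-dream request body.
# Usage: dream_body STORE_ID MODEL_ID BEHAVIOR SESSION_ID...
# Assumption: no argument contains characters that need JSON escaping.
dream_body() {
  [ "$#" -ge 3 ] || return 1
  local store="$1" model="$2" behavior="$3" ids output
  shift 3

  # session_ids must hold 1 to 100 IDs with no duplicates.
  if [ "$#" -lt 1 ] || [ "$#" -gt 100 ]; then
    echo "give 1 to 100 session IDs" >&2
    return 1
  fi
  if [ -n "$(printf '%s\n' "$@" | sort | uniq -d)" ]; then
    echo "session IDs must be unique" >&2
    return 1
  fi

  # Quote each ID, join with commas, and drop the trailing comma.
  ids=$(printf '"%s",' "$@")
  ids=${ids%,}

  case "$behavior" in
    create_new)
      output='{"type":"create_new"}' ;;
    update_existing)
      # The target must be the same store as the memory_store input.
      output="{\"type\":\"update_existing\",\"memory_store_id\":\"$store\"}" ;;
    *)
      echo "unknown output behavior: $behavior" >&2
      return 1 ;;
  esac

  printf '{"inputs":[{"type":"memory_store","memory_store_id":"%s"},{"type":"sessions","session_ids":[%s]}],"model":"%s","output_behavior":%s}\n' \
      "$store" "$ids" "$model" "$output"
}

# Hypothetical IDs, for illustration only.
dream_body memstore_example my-model-id update_existing sesn_a sesn_b
```

Reusing one `store` value for both the input and the `update_existing` target keeps the two IDs from drifting apart.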

### Returns

- `BetaDream object`

  An asynchronous job that reads a memory store and past sessions, then writes a reorganized version of that memory store.

  By default, the dream writes its result to a new memory store and doesn't change the input memory store. With `output_behavior` set to `update_existing`, it writes its result into the input memory store instead.

  The Dreams API is in research preview: the request and response shapes are volatile and may change without the deprecation period that applies to stable endpoints.

  See the [Dreams guide](https://platform.claude.com/docs/en/managed-agents/dreams?sdk=http#how-it-works) for what a dream reads and produces.

  - `type: "dream"`

  - `id: string`

    The unique ID of the dream (`drm_...`).

  - `archived_at: string or null`

    When the dream was archived, in RFC 3339 format, or `null` if it hasn't been archived.

    format: date-time

  - `created_at: string`

    When the dream was created, in RFC 3339 format.

    Lists of dreams are sorted by this time, newest first.

    format: date-time

  - `ended_at: string or null`

    When the dream reached `completed`, `failed`, or `canceled`, in RFC 3339 format, or `null` if it is still `pending` or `running`.

    format: date-time

  - `error: BetaDreamErrorObject or null`

    Why the dream failed, or `null` if `status` isn't `failed`.

    - `type: string`

      A code for why the dream failed, such as `timeout` or `internal_error`.

      The [Dreams guide](https://platform.claude.com/docs/en/managed-agents/dreams?sdk=http#errors) lists common error codes and when they occur.

    - `message: string`

      A human-readable explanation of why the dream failed.

  - `inputs: array of BetaDreamInput`

    The sources that the dream reads, from the request that created it.

    - `BetaDreamMemoryStoreInput object`

      The memory store that a dream reads, given as an entry in `inputs`.

      With `output_behavior` set to `update_existing`, the dream writes its result into this memory store. Otherwise the dream doesn't change it.

      - `type: "memory_store"`

      - `memory_store_id: string`

        The ID of the memory store for the dream to read (`memstore_...`).

        The memory store must be in the same workspace as the dream and must not be archived.

        minLength: 1

    - `BetaDreamSessionsInput object`

      The sessions that a dream reads, given as an entry in `inputs`.

      - `type: "sessions"`

      - `session_ids: array of string`

        The IDs of the sessions whose transcripts the dream reads (`sesn_...`).

        Give 1 to 100 IDs, with no duplicates. Each session must be in the same workspace as the dream. Responses list the IDs in sorted order.

  - `instructions: string or null`

    The guidance given when the dream was created, or `null` if none was given.

  - `model: BetaDreamModelConfig`

    The model that runs the dream, from the request that created it.

    The dream uses this model for all of its work. The response always gives the model as an object, even if the request gave only a model ID.

    - `id: string`

      The ID of the model that runs the dream, as given in the request that created it.

      minLength: 1, maxLength: 256

    - `speed: optional "standard" or "fast"`

      How fast the model generates output for the dream. Always `standard`.

      - `"standard"`

      - `"fast"`

  - `output_behavior: BetaOutputBehavior`

    Where the dream writes its result, as set in the request that created the dream. If that request left out `output_behavior`, the dream uses the `create_new` behavior.

    - `BetaOutputBehaviorCreateNew object`

      Write the result to a new memory store that starts as a copy of the input memory store. This is the default.

      The new memory store is in the same workspace as the dream. The dream doesn't change the input memory store.

      - `type: "create_new"`

    - `BetaOutputBehaviorUpdateExisting object`

      Write the result into the input memory store instead of a new memory store.

      The credential must be allowed to write memory stores, or the request returns a 403 error. If another `update_existing` dream on the same memory store hasn't fully stopped, the request returns a 409 error.

      - `type: "update_existing"`

      - `memory_store_id: string`

        The ID of the memory store for the dream to write its result to (`memstore_...`). It must be the memory store in the `memory_store` entry of `inputs`.

        minLength: 1

  - `outputs: array of BetaDreamOutput`

    A one-item array that references the memory store holding the dream's result, or an empty array until the dream records that memory store.

    The array is empty while the dream is `pending` and for a short time after it starts `running`. It can stay empty if the dream fails or is canceled before then. The memory store holds the complete result only once `status` is `completed`.

    See the [Dreams guide](https://platform.claude.com/docs/en/managed-agents/dreams?sdk=http#use-the-output) for how to review and use the result.

    - `type: "memory_store"`

    - `memory_store_id: string`

      The ID of the memory store that the dream writes its result to (`memstore_...`).

      With `output_behavior` set to `create_new`, this is a new memory store. With `update_existing`, it is the input memory store.

  - `session_id: string or null`

    The ID of the session that runs the dream (`sesn_...`), or `null` if that session hasn't started.

    Stream that session's events to follow what the dream reads and writes.

    See the [Dreams guide](https://platform.claude.com/docs/en/managed-agents/dreams?sdk=http#watch-the-pipeline-run) for how to watch a running dream.

  - `status: BetaDreamStatus`

    Where a dream is in its lifecycle.

    `completed`, `failed`, and `canceled` are final: once a dream has one of these statuses, its status doesn't change again.

    See the [Dreams guide](https://platform.claude.com/docs/en/managed-agents/dreams?sdk=http#lifecycle) for what each status means.

    - `"pending"`

      The dream is waiting to start and hasn't read its inputs yet.

      `outputs` is empty and every `usage` count is zero.

    - `"running"`

      The dream is reading its inputs and writing its result.

      `usage` updates while the dream has this status.

    - `"completed"`

      The dream finished and its output memory store holds the complete result.

    - `"failed"`

      The dream stopped with an error, which `error` describes.

      If `outputs` references a memory store, that memory store keeps what the dream wrote before it stopped.

    - `"canceled"`

      A cancel request stopped the dream before it reached `completed` or `failed`.

      If `outputs` references a memory store, that memory store keeps what the dream wrote. `usage` can keep changing after the cancel.

  - `usage: BetaDreamUsage`

    The dream's token counts, which stop changing once its `status` is `completed` or `failed`. After a cancel, they can keep changing.

    - `cache_creation_input_tokens: number`

      The dream's input tokens that were written to the prompt cache, for both the 5-minute and 1-hour cache durations.

      format: int32

    - `cache_read_input_tokens: number`

      The dream's input tokens that were read from the prompt cache.

      format: int32

    - `input_tokens: number`

      The dream's input tokens that weren't read from or written to the prompt cache.

      format: int32

    - `output_tokens: number`

      The tokens that the model generated for the dream.

      format: int32
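
Because `input_tokens` excludes tokens read from or written to the cache, the three input counts can be added to get a total. This sketch does that and also checks whether the counts are final for a given status. The function names and the sample counts are hypothetical, and the `sed` extraction assumes each key and its value are on the same line; a JSON parser such as `jq` is more robust.

```bash
# Hypothetical helper: print one numeric usage field from a JSON string.
# Assumption: the key and its value are on the same line.
usage_field() {
  printf '%s\n' "$2" |
    sed -n "s/.*\"$1\"[[:space:]]*:[[:space:]]*\([0-9][0-9]*\).*/\1/p"
}

# Hypothetical helper: uncached + cache-write + cache-read input tokens.
total_input_tokens() {
  echo $(( $(usage_field input_tokens "$1") \
         + $(usage_field cache_creation_input_tokens "$1") \
         + $(usage_field cache_read_input_tokens "$1") ))
}

# Hypothetical helper: succeed only for statuses where usage stops changing.
# canceled is a final status, but its usage can keep changing.
usage_is_final() {
  case "$1" in
    completed|failed) return 0 ;;
    *) return 1 ;;
  esac
}

# Made-up counts, for illustration only.
sample='{"cache_creation_input_tokens": 1200, "cache_read_input_tokens": 800, "input_tokens": 500, "output_tokens": 300}'
total_input_tokens "$sample"  # prints 2500
```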

### Example

```bash
# Placeholder values: replace the memory store ID, session ID, and model ID with your own.
curl https://api.anthropic.com/v1/dreams \
    -H 'Content-Type: application/json' \
    -H 'anthropic-version: 2026-10-21' \
    -H 'anthropic-beta: dreaming-2026-04-21' \
    -H "Authorization: Bearer $ANTHROPIC_API_KEY" \
    -d '{
          "inputs": [
            {
              "memory_store_id": "x",
              "type": "memory_store"
            },
            {
              "session_ids": ["string"],
              "type": "sessions"
            }
          ],
          "model": "string"
        }'
```

#### Response (200)

```json
{
  "id": "id",
  "archived_at": "2019-12-27T18:11:19.117Z",
  "created_at": "2019-12-27T18:11:19.117Z",
  "ended_at": "2019-12-27T18:11:19.117Z",
  "error": {
    "message": "message",
    "type": "type"
  },
  "inputs": [
    {
      "memory_store_id": "x",
      "type": "memory_store"
    }
  ],
  "instructions": "instructions",
  "model": {
    "id": "x",
    "speed": "standard"
  },
  "output_behavior": {
    "type": "create_new"
  },
  "outputs": [
    {
      "memory_store_id": "memory_store_id",
      "type": "memory_store"
    }
  ],
  "session_id": "session_id",
  "status": "pending",
  "type": "dream",
  "usage": {
    "cache_creation_input_tokens": 0,
    "cache_read_input_tokens": 0,
    "input_tokens": 0,
    "output_tokens": 0
  }
}
```
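
A caller usually needs the new dream's `id` for polling and a way to tell the documented 403 and 409 errors apart. This is a minimal sketch: the function name `create_dream` and its return codes are hypothetical, and it finds the dream's ID by its `drm_` prefix so that it doesn't pick up `model.id`.

```bash
# Hypothetical helper: create a dream from a JSON body and print its ID.
# Returns 0 on success, 2 on a 409 (retry later), and 1 on other errors.
# Assumes ANTHROPIC_API_KEY is set.
create_dream() {
  local response code
  # -w appends the HTTP status code on its own line after the body.
  response=$(curl -sS -w '\n%{http_code}' https://api.anthropic.com/v1/dreams \
      -H 'Content-Type: application/json' \
      -H 'anthropic-version: 2026-10-21' \
      -H 'anthropic-beta: dreaming-2026-04-21' \
      -H "Authorization: Bearer $ANTHROPIC_API_KEY" \
      -d "$1") || return 1
  code=$(printf '%s\n' "$response" | tail -n 1)

  case "$code" in
    200)
      # Match only an "id" whose value starts with drm_.
      printf '%s\n' "$response" |
        sed -n 's/.*"id"[[:space:]]*:[[:space:]]*"\(drm_[^"]*\)".*/\1/p' ;;
    403)
      echo "403: the credential may not be allowed to write memory stores" >&2
      return 1 ;;
    409)
      echo "409: another update_existing dream may still be stopping" >&2
      return 2 ;;
    *)
      echo "unexpected HTTP status: $code" >&2
      return 1 ;;
  esac
}
```

The 409 case gets its own return code because it can clear once the other dream has fully stopped, while a 403 needs a change to the credential.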

### Example (Claude Platform on AWS)

```bash
# Placeholder values: replace the memory store ID, session ID, and model ID with your own.
curl https://aws-external-anthropic.$AWS_REGION.api.aws/v1/dreams \
    -H 'Content-Type: application/json' \
    -H 'anthropic-version: 2026-10-21' \
    -H 'anthropic-beta: dreaming-2026-04-21' \
    --aws-sigv4 "aws:amz:$AWS_REGION:aws-external-anthropic" \
    --user "$AWS_ACCESS_KEY_ID:$AWS_SECRET_ACCESS_KEY" \
    -H "x-amz-security-token: $AWS_SESSION_TOKEN" \
    -H "anthropic-workspace-id: $ANTHROPIC_AWS_WORKSPACE_ID" \
    -d '{
          "inputs": [
            {
              "memory_store_id": "x",
              "type": "memory_store"
            },
            {
              "session_ids": ["string"],
              "type": "sessions"
            }
          ],
          "model": "string"
        }'
```

### Example (Google Cloud, Anthropic managed)

```bash
# Placeholder values: replace the memory store ID, session ID, and model ID with your own.
curl https://claude.googleapis.com/v1/projects/$ANTHROPIC_GOOGLE_CLOUD_PROJECT/locations/global/workspaces/$ANTHROPIC_GOOGLE_CLOUD_WORKSPACE_ID/invoke/v1/dreams \
    -H 'Content-Type: application/json' \
    -H 'anthropic-version: 2026-10-21' \
    -H 'anthropic-beta: dreaming-2026-04-21' \
    -H "Authorization: Bearer $(gcloud auth application-default print-access-token)" \
    -d '{
          "inputs": [
            {
              "memory_store_id": "x",
              "type": "memory_store"
            },
            {
              "session_ids": ["string"],
              "type": "sessions"
            }
          ],
          "model": "string"
        }'
```

## List Dreams

**GET** `/v1/dreams`

List the dreams in the workspace, newest first.

Archived dreams are left out unless `include_archived` is `true`.

See the [Dreams guide](https://platform.claude.com/docs/en/managed-agents/dreams?sdk=http#list-dreams) for how to page through dreams.

### Query parameters

- `"created_at[gt]": optional string`

  Return only dreams created after this time (exclusive), in RFC 3339 format.

  format: date-time

- `"created_at[lt]": optional string`

  Return only dreams created before this time (exclusive), in RFC 3339 format.

  format: date-time

- `include_archived: optional boolean`

  Whether to include archived dreams. Defaults to `false`.

- `limit: optional number`

  The maximum number of dreams to return, from 1 to 100. Defaults to 20.

  format: int32, maximum: 100

- `page: optional string`

  The cursor for the page to return, taken from `next_page` in a previous response.

  Leave it out to get the first page.

- `"statuses[]": optional array of BetaDreamStatus`

  Return only dreams that have one of these statuses.

  Repeat the parameter to give more than one status. Leave it out to return dreams of every status.

  - `"pending"`

    The dream is waiting to start and hasn't read its inputs yet.

    `outputs` is empty and every `usage` count is zero.

  - `"running"`

    The dream is reading its inputs and writing its result.

    `usage` updates while the dream has this status.

  - `"completed"`

    The dream finished and its output memory store holds the complete result.

  - `"failed"`

    The dream stopped with an error, which `error` describes.

    If `outputs` references a memory store, that memory store keeps what the dream wrote before it stopped.

  - `"canceled"`

    A cancel request stopped the dream before it reached `completed` or `failed`.

    If `outputs` references a memory store, that memory store keeps what the dream wrote. `usage` can keep changing after the cancel.
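
The filters above can be combined in one request. This sketch repeats `statuses[]` once per status and adds a `created_at[gt]` bound. The function name `list_dreams_since` and the timestamp in the usage note are hypothetical.

```bash
# Hypothetical helper: list dreams created after a time, filtered by status.
# Usage: list_dreams_since RFC3339_TIME [STATUS...]
# Assumes ANTHROPIC_API_KEY is set.
list_dreams_since() {
  local since="$1" count state
  shift
  count="$#"

  # Append one statuses[] parameter per status, then drop the bare statuses.
  for state in "$@"; do
    set -- "$@" --data-urlencode "statuses[]=$state"
  done
  shift "$count"

  # -G puts the data in the query string of a GET request.
  # -g turns off curl's URL globbing, which treats [ and ] as special.
  curl -g -G https://api.anthropic.com/v1/dreams \
      -H 'anthropic-version: 2026-10-21' \
      -H 'anthropic-beta: dreaming-2026-04-21' \
      -H "Authorization: Bearer $ANTHROPIC_API_KEY" \
      --data-urlencode "created_at[gt]=$since" \
      "$@"
}
```

For example, `list_dreams_since 2026-10-01T00:00:00Z failed canceled` asks for dreams that stopped without completing. `--data-urlencode` matters for timestamps with an offset such as `+02:00`, because an unencoded `+` in a query string is often read as a space.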

### Headers

- `"anthropic-version": optional string`

  The version of the Claude API you want to use.

  Read more about [versioning and our version history](https://platform.claude.com/docs/en/api/versioning?sdk=http).

- `"anthropic-beta": optional array of AnthropicBeta`

  This endpoint is in beta: requests must send `dreaming-2026-04-21` in this header.

  - `string`

  - `"computer-use-2024-10-22"`

  - `"computer-use-2025-01-24"`

  - `"output-128k-2025-02-19"`

  - `"mcp-client-2025-04-04"`

  - `"mcp-client-2025-11-20"`

  - `"dev-full-thinking-2025-05-14"`

  - `"interleaved-thinking-2025-05-14"`

  - `"code-execution-2025-05-22"`

  - `"context-1m-2025-08-07"`

  - `"context-management-2025-06-27"`

  - `"model-context-window-exceeded-2025-08-26"`

  - `"fast-mode-2026-02-01"`

  - `"output-300k-2026-03-24"`

  - `"user-profiles-2026-03-24"`

  - `"user-profiles-2026-08-18"`

  - `"user-profiles-2026-09-04"`

  - `"advisor-tool-2026-03-01"`

  - `"managed-agents-2026-04-01"`

  - `"dreaming-2026-04-21"`

  - `"thinking-token-count-2026-05-13"`

  - `"server-side-fallback-2026-06-01"`

  - `"server-side-fallback-2026-07-01"`

  - `"fallback-credit-2026-06-01"`

  - `"fallback-credit-2026-07-01"`

  - `"agent-memory-2026-07-22"`

  - `"mid-conversation-tool-changes-2026-07-01"`

  - `"compact-2026-01-12"`

  - `"computer-use-2025-11-24"`

  - `"mcp-tunnels-2026-06-22"`

  - `"structured-outputs-2025-11-13"`

  - `"task-budgets-2026-03-13"`

  - `"thinking-display-updates-2026-08-18"`

  - `"mid-conversation-output-config-2026-07-01"`

  - `"thinking-binding-controls-2026-08-01"`

  - `"mid-conversation-system-clear-at-2026-08-21"`

  - `"compact-2026-09-04"`

  - `"inline-tools-2026-09-15"`

  - `"mcp-client-2026-09-15"`

  - `"ce-plugins-2026-09-01"`

  - `"spend-limit-reads-2026-09-26"`

  - `"telemetry-destinations-2026-08-11"`

  - `"webhooks-2026-10-07"`

  - `"admin-user-sign-out-2026-10-08"`

  - `"message-threads-2026-08-12"`

  - `"analytics-usage-cost-2026-08-24"`

  - `"experimental-claude-tag-2026-10-21"`

  - `"admin-ip-allowlist-2026-10-22"`

  - `"ce-claude-code-managed-settings-2026-10-06"`

  - `"ce-connectors-2026-09-16"`

  - `"ce-project-tags-2026-10-09"`

  - `"efs-2026-10-01"`

  - `"google-managed-data-controls-2026-09-01"`

  - `"mcp-client-2026-11-21"`

  - `"platform-efs-attestation-2026-11-05"`

  - `"resumption-2026-10-08"`

  - `"thinking-display-titles-2026-12-01"`

  - `"user-profiles-billing-2026-10-01"`

- `"anthropic-workspace-id": optional string`

  Optional header to select the Workspace for this request. The value is a Workspace ID (for example, `wrkspc_011CZkZaBF1tNoB5wlCeusgy`).

  This header is needed only for credentials that can act on more than one Workspace. A credential that belongs to a specific Workspace may omit it; if sent, it must match that Workspace.

### Returns

- `data: array of BetaDream`

  The dreams on this page, newest first.

  - `type: "dream"`

  - `id: string`

    The unique ID of the dream (`drm_...`).

  - `archived_at: string or null`

    When the dream was archived, in RFC 3339 format, or `null` if it hasn't been archived.

    format: date-time

  - `created_at: string`

    When the dream was created, in RFC 3339 format.

    Lists of dreams are sorted by this time, newest first.

    format: date-time

  - `ended_at: string or null`

    When the dream reached `completed`, `failed`, or `canceled`, in RFC 3339 format, or `null` if it is still `pending` or `running`.

    format: date-time

  - `error: BetaDreamErrorObject or null`

    Why the dream failed, or `null` if `status` isn't `failed`.

    - `type: string`

      A code for why the dream failed, such as `timeout` or `internal_error`.

      The [Dreams guide](https://platform.claude.com/docs/en/managed-agents/dreams?sdk=http#errors) lists common error codes and when they occur.

    - `message: string`

      A human-readable explanation of why the dream failed.

  - `inputs: array of BetaDreamInput`

    The sources that the dream reads, from the request that created it.

    - `BetaDreamMemoryStoreInput object`

      The memory store that a dream reads, given as an entry in `inputs`.

      With `output_behavior` set to `update_existing`, the dream writes its result into this memory store. Otherwise the dream doesn't change it.

      - `type: "memory_store"`

      - `memory_store_id: string`

        The ID of the memory store for the dream to read (`memstore_...`).

        The memory store must be in the same workspace as the dream and must not be archived.

        minLength: 1

    - `BetaDreamSessionsInput object`

      The sessions that a dream reads, given as an entry in `inputs`.

      - `type: "sessions"`

      - `session_ids: array of string`

        The IDs of the sessions whose transcripts the dream reads (`sesn_...`).

        Give 1 to 100 IDs, with no duplicates. Each session must be in the same workspace as the dream. Responses list the IDs in sorted order.

  - `instructions: string or null`

    The guidance given when the dream was created, or `null` if none was given.

  - `model: BetaDreamModelConfig`

    The model that runs the dream, from the request that created it.

    The dream uses this model for all of its work. The response always gives the model as an object, even if the request gave only a model ID.

    - `id: string`

      The ID of the model that runs the dream, as given in the request that created it.

      minLength: 1, maxLength: 256

    - `speed: optional "standard" or "fast"`

      How fast the model generates output for the dream. Always `standard`.

      - `"standard"`

      - `"fast"`

  - `output_behavior: BetaOutputBehavior`

    Where the dream writes its result, as set in the request that created the dream. If that request left out `output_behavior`, the dream uses the `create_new` behavior.

    - `BetaOutputBehaviorCreateNew object`

      Write the result to a new memory store that starts as a copy of the input memory store. This is the default.

      The new memory store is in the same workspace as the dream. The dream doesn't change the input memory store.

      - `type: "create_new"`

    - `BetaOutputBehaviorUpdateExisting object`

      Write the result into the input memory store instead of a new memory store.

      The credential must be allowed to write memory stores, or the request returns a 403 error. If another `update_existing` dream on the same memory store hasn't fully stopped, the request returns a 409 error.

      - `type: "update_existing"`

      - `memory_store_id: string`

        The ID of the memory store for the dream to write its result to (`memstore_...`). It must be the memory store in the `memory_store` entry of `inputs`.

        minLength: 1

  - `outputs: array of BetaDreamOutput`

    A one-item array that references the memory store holding the dream's result, or an empty array until the dream records that memory store.

    The array is empty while the dream is `pending` and for a short time after it starts `running`. It can stay empty if the dream fails or is canceled before then. The memory store holds the complete result only once `status` is `completed`.

    See the [Dreams guide](https://platform.claude.com/docs/en/managed-agents/dreams?sdk=http#use-the-output) for how to review and use the result.

    - `type: "memory_store"`

    - `memory_store_id: string`

      The ID of the memory store that the dream writes its result to (`memstore_...`).

      With `output_behavior` set to `create_new`, this is a new memory store. With `update_existing`, it is the input memory store.

  - `session_id: string or null`

    The ID of the session that runs the dream (`sesn_...`), or `null` if that session hasn't started.

    Stream that session's events to follow what the dream reads and writes.

    See the [Dreams guide](https://platform.claude.com/docs/en/managed-agents/dreams?sdk=http#watch-the-pipeline-run) for how to watch a running dream.

  - `status: BetaDreamStatus`

    Where a dream is in its lifecycle.

    `completed`, `failed`, and `canceled` are final: once a dream has one of these statuses, its status doesn't change again.

    See the [Dreams guide](https://platform.claude.com/docs/en/managed-agents/dreams?sdk=http#lifecycle) for what each status means.

    - `"pending"`

      The dream is waiting to start and hasn't read its inputs yet.

      `outputs` is empty and every `usage` count is zero.

    - `"running"`

      The dream is reading its inputs and writing its result.

      `usage` updates while the dream has this status.

    - `"completed"`

      The dream finished and its output memory store holds the complete result.

    - `"failed"`

      The dream stopped with an error, which `error` describes.

      If `outputs` references a memory store, that memory store keeps what the dream wrote before it stopped.

    - `"canceled"`

      A cancel request stopped the dream before it reached `completed` or `failed`.

      If `outputs` references a memory store, that memory store keeps what the dream wrote. `usage` can keep changing after the cancel.

  - `usage: BetaDreamUsage`

    The dream's token counts, which stop changing once its `status` is `completed` or `failed`. After a cancel, they can keep changing.

    - `cache_creation_input_tokens: number`

      The dream's input tokens that were written to the prompt cache, for both the 5-minute and 1-hour cache durations.

      format: int32

    - `cache_read_input_tokens: number`

      The dream's input tokens that were read from the prompt cache.

      format: int32

    - `input_tokens: number`

      The dream's input tokens that weren't read from or written to the prompt cache.

      format: int32

    - `output_tokens: number`

      The tokens that the model generated for the dream.

      format: int32

- `next_page: string or null`

  The cursor for the next page, or `null` if this is the last page.

  Pass it as `page` to get the next page.
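
Paging can be sketched as a loop that feeds `next_page` back in as `page` until it is `null`. The function name `list_all_dream_ids` is hypothetical, and the text matching assumes that the cursor contains no JSON escape sequences; a JSON parser such as `jq` is more robust.

```bash
# Hypothetical helper: print the ID of every non-archived dream, newest first.
# Assumes ANTHROPIC_API_KEY is set.
list_all_dream_ids() {
  local page="" response
  while :; do
    # Leave out page on the first request.
    if [ -n "$page" ]; then
      set -- --data-urlencode "page=$page"
    else
      set --
    fi

    # -f makes curl fail on HTTP errors; -G sends the data as a query string.
    response=$(curl -fsS -G https://api.anthropic.com/v1/dreams \
        -H 'anthropic-version: 2026-10-21' \
        -H 'anthropic-beta: dreaming-2026-04-21' \
        -H "Authorization: Bearer $ANTHROPIC_API_KEY" \
        --data-urlencode 'limit=100' \
        "$@") || return 1

    # Keep only "id" values that start with drm_, which skips model IDs.
    printf '%s\n' "$response" |
      grep -o '"id"[[:space:]]*:[[:space:]]*"drm_[^"]*"' |
      sed 's/.*"\(drm_[^"]*\)"/\1/'

    # Assumption: the cursor has no JSON escapes. A null value yields "".
    page=$(printf '%s\n' "$response" |
      sed -n 's/.*"next_page"[[:space:]]*:[[:space:]]*"\([^"]*\)".*/\1/p')
    [ -n "$page" ] || break
  done
}
```

Setting `limit` to its maximum of 100 keeps the number of requests low.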

### Example

```bash
curl https://api.anthropic.com/v1/dreams \
    -H 'anthropic-version: 2026-10-21' \
    -H 'anthropic-beta: dreaming-2026-04-21' \
    -H "Authorization: Bearer $ANTHROPIC_API_KEY"
```

#### Response (200)

```json
{
  "data": [
    {
      "id": "id",
      "archived_at": "2019-12-27T18:11:19.117Z",
      "created_at": "2019-12-27T18:11:19.117Z",
      "ended_at": "2019-12-27T18:11:19.117Z",
      "error": {
        "message": "message",
        "type": "type"
      },
      "inputs": [
        {
          "memory_store_id": "x",
          "type": "memory_store"
        }
      ],
      "instructions": "instructions",
      "model": {
        "id": "x",
        "speed": "standard"
      },
      "output_behavior": {
        "type": "create_new"
      },
      "outputs": [
        {
          "memory_store_id": "memory_store_id",
          "type": "memory_store"
        }
      ],
      "session_id": "session_id",
      "status": "pending",
      "type": "dream",
      "usage": {
        "cache_creation_input_tokens": 0,
        "cache_read_input_tokens": 0,
        "input_tokens": 0,
        "output_tokens": 0
      }
    }
  ],
  "next_page": "next_page"
}
```

### Example (Claude Platform on AWS)

```bash
curl https://aws-external-anthropic.$AWS_REGION.api.aws/v1/dreams \
    -H 'anthropic-version: 2026-10-21' \
    -H 'anthropic-beta: dreaming-2026-04-21' \
    --aws-sigv4 "aws:amz:$AWS_REGION:aws-external-anthropic" \
    --user "$AWS_ACCESS_KEY_ID:$AWS_SECRET_ACCESS_KEY" \
    -H "x-amz-security-token: $AWS_SESSION_TOKEN" \
    -H "anthropic-workspace-id: $ANTHROPIC_AWS_WORKSPACE_ID"
```

### Example (Google Cloud, Anthropic managed)

```bash
curl https://claude.googleapis.com/v1/projects/$ANTHROPIC_GOOGLE_CLOUD_PROJECT/locations/global/workspaces/$ANTHROPIC_GOOGLE_CLOUD_WORKSPACE_ID/invoke/v1/dreams \
    -H 'anthropic-version: 2026-10-21' \
    -H 'anthropic-beta: dreaming-2026-04-21' \
    -H "Authorization: Bearer $(gcloud auth application-default print-access-token)"
```

## Get a Dream

**GET** `/v1/dreams/{dream_id}`

Get a dream by ID to check its status, output memory store, and token usage.

This endpoint also returns archived dreams.

See the [Dreams guide](https://platform.claude.com/docs/en/managed-agents/dreams?sdk=http#track-progress) for how to poll a dream and what each status means.
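
Polling can be sketched as a loop that gets the dream until `status` is `completed`, `failed`, or `canceled`. The function name `wait_for_dream`, its return codes, and the 10-second default interval are assumptions for illustration, not values from the API.

```bash
# Hypothetical helper: poll a dream until its status is final, then print it.
# Usage: wait_for_dream DREAM_ID [INTERVAL_SECONDS]
# Returns 0 if completed, 1 if failed or canceled, and 2 on other errors.
# Assumes ANTHROPIC_API_KEY is set. The 10-second default is an assumption.
wait_for_dream() {
  local id="$1" interval="${2:-10}" response state
  while :; do
    # -f makes curl fail on HTTP errors.
    response=$(curl -fsS "https://api.anthropic.com/v1/dreams/$id" \
        -H 'anthropic-version: 2026-10-21' \
        -H 'anthropic-beta: dreaming-2026-04-21' \
        -H "Authorization: Bearer $ANTHROPIC_API_KEY") || return 2

    state=$(printf '%s\n' "$response" |
      sed -n 's/.*"status"[[:space:]]*:[[:space:]]*"\([a-z]*\)".*/\1/p')

    case "$state" in
      completed)
        printf '%s\n' "$response"
        return 0 ;;
      failed|canceled)
        # Any output memory store may hold only a partial result.
        printf '%s\n' "$response"
        return 1 ;;
      pending|running)
        sleep "$interval" ;;
      *)
        echo "unexpected status: $state" >&2
        return 2 ;;
    esac
  done
}
```

Only a return code of 0 means the output memory store holds the complete result. The loop has no overall time limit, so a production caller would likely add one.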

### Path parameters

- `dream_id: string`

  The ID of the dream to get (`drm_...`).

### Headers

- `"anthropic-version": optional string`

  The version of the Claude API you want to use.

  Read more about [versioning and our version history](https://platform.claude.com/docs/en/api/versioning?sdk=http).

- `"anthropic-beta": optional array of AnthropicBeta`

  This endpoint is in beta: requests must send `dreaming-2026-04-21` in this header.

  - `string`

  - `"computer-use-2024-10-22"`

  - `"computer-use-2025-01-24"`

  - `"output-128k-2025-02-19"`

  - `"mcp-client-2025-04-04"`

  - `"mcp-client-2025-11-20"`

  - `"dev-full-thinking-2025-05-14"`

  - `"interleaved-thinking-2025-05-14"`

  - `"code-execution-2025-05-22"`

  - `"context-1m-2025-08-07"`

  - `"context-management-2025-06-27"`

  - `"model-context-window-exceeded-2025-08-26"`

  - `"fast-mode-2026-02-01"`

  - `"output-300k-2026-03-24"`

  - `"user-profiles-2026-03-24"`

  - `"user-profiles-2026-08-18"`

  - `"user-profiles-2026-09-04"`

  - `"advisor-tool-2026-03-01"`

  - `"managed-agents-2026-04-01"`

  - `"dreaming-2026-04-21"`

  - `"thinking-token-count-2026-05-13"`

  - `"server-side-fallback-2026-06-01"`

  - `"server-side-fallback-2026-07-01"`

  - `"fallback-credit-2026-06-01"`

  - `"fallback-credit-2026-07-01"`

  - `"agent-memory-2026-07-22"`

  - `"mid-conversation-tool-changes-2026-07-01"`

  - `"compact-2026-01-12"`

  - `"computer-use-2025-11-24"`

  - `"mcp-tunnels-2026-06-22"`

  - `"structured-outputs-2025-11-13"`

  - `"task-budgets-2026-03-13"`

  - `"thinking-display-updates-2026-08-18"`

  - `"mid-conversation-output-config-2026-07-01"`

  - `"thinking-binding-controls-2026-08-01"`

  - `"mid-conversation-system-clear-at-2026-08-21"`

  - `"compact-2026-09-04"`

  - `"inline-tools-2026-09-15"`

  - `"mcp-client-2026-09-15"`

  - `"ce-plugins-2026-09-01"`

  - `"spend-limit-reads-2026-09-26"`

  - `"telemetry-destinations-2026-08-11"`

  - `"webhooks-2026-10-07"`

  - `"admin-user-sign-out-2026-10-08"`

  - `"message-threads-2026-08-12"`

  - `"analytics-usage-cost-2026-08-24"`

  - `"experimental-claude-tag-2026-10-21"`

  - `"admin-ip-allowlist-2026-10-22"`

  - `"ce-claude-code-managed-settings-2026-10-06"`

  - `"ce-connectors-2026-09-16"`

  - `"ce-project-tags-2026-10-09"`

  - `"efs-2026-10-01"`

  - `"google-managed-data-controls-2026-09-01"`

  - `"mcp-client-2026-11-21"`

  - `"platform-efs-attestation-2026-11-05"`

  - `"resumption-2026-10-08"`

  - `"thinking-display-titles-2026-12-01"`

  - `"user-profiles-billing-2026-10-01"`

- `"anthropic-workspace-id": optional string`

  Optional header to select the Workspace for this request. The value is a Workspace ID (for example, `wrkspc_011CZkZaBF1tNoB5wlCeusgy`).

  This header is needed only for credentials that can act on more than one Workspace. A credential that belongs to a specific Workspace may omit it; if sent, it must match that Workspace.
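
One way to apply these header rules is a small wrapper that always sends the version, beta, and authorization headers and adds `anthropic-workspace-id` only when a Workspace ID is set. This is a sketch: the function name `dreams_curl` and the variable `ANTHROPIC_WORKSPACE_ID` are hypothetical.

```bash
# Hypothetical wrapper: run curl with the headers the Dreams endpoints use.
# ANTHROPIC_WORKSPACE_ID is an assumed variable name; leave it unset for
# a credential that belongs to a single Workspace.
dreams_curl() {
  if [ -n "${ANTHROPIC_WORKSPACE_ID:-}" ]; then
    # Prepend the optional header to the caller's arguments.
    set -- -H "anthropic-workspace-id: $ANTHROPIC_WORKSPACE_ID" "$@"
  fi
  curl -sS \
      -H 'anthropic-version: 2026-10-21' \
      -H 'anthropic-beta: dreaming-2026-04-21' \
      -H "Authorization: Bearer $ANTHROPIC_API_KEY" \
      "$@"
}
```

For example, `dreams_curl "https://api.anthropic.com/v1/dreams/$DREAM_ID"` gets a dream.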

### Returns

- `BetaDream object`

  An asynchronous job that reads a memory store and past sessions, then writes a reorganized version of that memory store.

  By default, the dream writes its result to a new memory store and doesn't change the input memory store. With `output_behavior` set to `update_existing`, it writes its result into the input memory store instead.

  The Dreams API is in research preview: the request and response shapes are volatile and may change without the deprecation period that applies to stable endpoints.

  See the [Dreams guide](https://platform.claude.com/docs/en/managed-agents/dreams?sdk=http#how-it-works) for what a dream reads and produces.

  - `type: "dream"`

  - `id: string`

    The unique ID of the dream (`drm_...`).

  - `archived_at: string or null`

    When the dream was archived, as an RFC 3339 timestamp, or `null` if it hasn't been archived.

    format: date-time

  - `created_at: string`

    When the dream was created, as an RFC 3339 timestamp.

    Lists of dreams are sorted by this time, newest first.

    format: date-time

  - `ended_at: string or null`

    When the dream reached `completed`, `failed`, or `canceled`, as an RFC 3339 timestamp, or `null` if it is still `pending` or `running`.

    format: date-time

  - `error: BetaDreamErrorObject or null`

    Why the dream failed, or `null` if `status` isn't `failed`.

    - `type: string`

      A code for why the dream failed, such as `timeout` or `internal_error`.

      The [Dreams guide](https://platform.claude.com/docs/en/managed-agents/dreams?sdk=http#errors) lists common error codes and when they occur.

    - `message: string`

      A human-readable explanation of why the dream failed.

  - `inputs: array of BetaDreamInput`

    The sources that the dream reads, from the request that created it.

    - `BetaDreamMemoryStoreInput object`

      The memory store that a dream reads, given as an entry in `inputs`.

      With `output_behavior` set to `update_existing`, the dream writes its result into this memory store. Otherwise, the dream doesn't change it.

      - `type: "memory_store"`

      - `memory_store_id: string`

        The ID of the memory store for the dream to read (`memstore_...`).

        The memory store must be in the same workspace as the dream and must not be archived.

        minLength: 1

    - `BetaDreamSessionsInput object`

      The sessions that a dream reads, given as an entry in `inputs`.

      - `type: "sessions"`

      - `session_ids: array of string`

        The IDs of the sessions whose transcripts the dream reads (`sesn_...`).

        The list must contain 1 to 100 IDs, with no duplicates. Each session must be in the same workspace as the dream. Responses list the IDs in sorted order.

  - `instructions: string or null`

    The guidance given when the dream was created, or `null` if none was given.

  - `model: BetaDreamModelConfig`

    The model that runs the dream, as set in the request that created it.

    The dream uses this model for all of its work. The response always gives the model as an object, even if the request gave only a model ID.

    - `id: string`

      The ID of the model that runs the dream, as given in the request that created it.

      minLength: 1, maxLength: 256

    - `speed: optional "standard" or "fast"`

      How fast the model generates output for the dream. The value is always `standard`, even though the type also lists `fast`.

      - `"standard"`

      - `"fast"`

  - `output_behavior: BetaOutputBehavior`

    Where the dream writes its result, as set in the request that created the dream. If that request omitted `output_behavior`, the dream uses `create_new`.

    - `BetaOutputBehaviorCreateNew object`

      Write the result to a new memory store that starts as a copy of the input memory store. This is the default.

      The new memory store is in the same workspace as the dream. The dream doesn't change the input memory store.

      - `type: "create_new"`

    - `BetaOutputBehaviorUpdateExisting object`

      Write the result into the input memory store instead of a new memory store.

      The credential must be allowed to write memory stores, or the create request returns a 403 error. If another `update_existing` dream on the same memory store hasn't fully stopped, the create request returns a 409 error.

      - `type: "update_existing"`

      - `memory_store_id: string`

        The ID of the memory store for the dream to write its result to (`memstore_...`). It must be the memory store in the `memory_store` entry of `inputs`.

        minLength: 1

  - `outputs: array of BetaDreamOutput`

    The memory store that holds the dream's result, as a one-item array. Until the dream records that memory store, the array has no items.

    The array is empty while the dream is `pending` and for a short time after it starts `running`. It can stay empty if the dream fails or is canceled before then. The memory store holds the complete result only once `status` is `completed`.

    See the [Dreams guide](https://platform.claude.com/docs/en/managed-agents/dreams?sdk=http#use-the-output) for how to review and use the result.

    - `type: "memory_store"`

    - `memory_store_id: string`

      The ID of the memory store that the dream writes its result to (`memstore_...`).

      With `output_behavior` set to `create_new`, this is a new memory store. With `update_existing`, it is the input memory store.

  - `session_id: string or null`

    The ID of the session that runs the dream (`sesn_...`), or `null` if that session hasn't started.

    Stream that session's events to follow what the dream reads and writes.

    See the [Dreams guide](https://platform.claude.com/docs/en/managed-agents/dreams?sdk=http#watch-the-pipeline-run) for how to watch a running dream.

  - `status: BetaDreamStatus`

    Where a dream is in its lifecycle.

    `completed`, `failed`, and `canceled` are final: once a dream has one of these statuses, its status doesn't change again.

    See the [Dreams guide](https://platform.claude.com/docs/en/managed-agents/dreams?sdk=http#lifecycle) for what each status means.

    - `"pending"`

      The dream is waiting to start and hasn't read its inputs yet.

      `outputs` is empty and every `usage` count is zero.

    - `"running"`

      The dream is reading its inputs and writing its result.

      `usage` updates while the dream has this status.

    - `"completed"`

      The dream finished and its output memory store holds the complete result.

    - `"failed"`

      The dream stopped with an error, which `error` describes.

      If `outputs` references a memory store, that memory store keeps what the dream wrote before it stopped.

    - `"canceled"`

      A cancel request stopped the dream before it reached `completed` or `failed`.

      If `outputs` references a memory store, that memory store keeps what the dream wrote. `usage` can keep changing after the cancel.

  - `usage: BetaDreamUsage`

    The dream's token counts, which stop changing once its `status` is `completed` or `failed`. After a cancel, they can keep changing.

    - `cache_creation_input_tokens: number`

      The dream's input tokens that were written to the prompt cache, for both the 5-minute and 1-hour cache durations.

      format: int32

    - `cache_read_input_tokens: number`

      The dream's input tokens that were read from the prompt cache.

      format: int32

    - `input_tokens: number`

      The dream's input tokens that weren't read from or written to the prompt cache.

      format: int32

    - `output_tokens: number`

      The tokens that the model generated for the dream.

      format: int32
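
The rules for `status` and `outputs` can be combined to decide whether the output memory store is ready to use. A minimal sketch follows; the function name `output_state`, its printed labels, and the file `dream.json` are hypothetical, and the commented usage assumes `jq` is installed.

```bash
# Hypothetical helper: classify a dream's output memory store.
# Usage: output_state STATUS MEMORY_STORE_ID  (pass "" when outputs is empty)
output_state() {
  local state="$1" store="${2:-}"
  if [ -z "$store" ]; then
    echo "none"            # the dream hasn't recorded an output memory store
    return 0
  fi
  case "$state" in
    completed) echo "complete" ;;        # holds the complete result
    failed|canceled) echo "partial" ;;   # keeps what the dream wrote
    *) echo "in-progress" ;;             # the dream is still writing
  esac
}

# With a saved response in dream.json (hypothetical file) and jq installed:
#   output_state "$(jq -r '.status' dream.json)" \
#       "$(jq -r '.outputs[0].memory_store_id // empty' dream.json)"
```

A non-empty `outputs` array alone doesn't mean the result is finished, so the sketch checks `status` as well.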

### Example

```bash
curl https://api.anthropic.com/v1/dreams/$DREAM_ID \
    -H 'anthropic-version: 2026-10-21' \
    -H 'anthropic-beta: dreaming-2026-04-21' \
    -H "Authorization: Bearer $ANTHROPIC_API_KEY"
```

#### Response (200)

```json
{
  "id": "id",
  "archived_at": "2019-12-27T18:11:19.117Z",
  "created_at": "2019-12-27T18:11:19.117Z",
  "ended_at": "2019-12-27T18:11:19.117Z",
  "error": {
    "message": "message",
    "type": "type"
  },
  "inputs": [
    {
      "memory_store_id": "x",
      "type": "memory_store"
    }
  ],
  "instructions": "instructions",
  "model": {
    "id": "x",
    "speed": "standard"
  },
  "output_behavior": {
    "type": "create_new"
  },
  "outputs": [
    {
      "memory_store_id": "memory_store_id",
      "type": "memory_store"
    }
  ],
  "session_id": "session_id",
  "status": "pending",
  "type": "dream",
  "usage": {
    "cache_creation_input_tokens": 0,
    "cache_read_input_tokens": 0,
    "input_tokens": 0,
    "output_tokens": 0
  }
}
```

### Example (Claude Platform on AWS)

```bash
curl https://aws-external-anthropic.$AWS_REGION.api.aws/v1/dreams/$DREAM_ID \
    -H 'anthropic-version: 2026-10-21' \
    -H 'anthropic-beta: dreaming-2026-04-21' \
    --aws-sigv4 "aws:amz:$AWS_REGION:aws-external-anthropic" \
    --user "$AWS_ACCESS_KEY_ID:$AWS_SECRET_ACCESS_KEY" \
    -H "x-amz-security-token: $AWS_SESSION_TOKEN" \
    -H "anthropic-workspace-id: $ANTHROPIC_AWS_WORKSPACE_ID"
```

### Example (Google Cloud, Anthropic managed)

```bash
curl https://claude.googleapis.com/v1/projects/$ANTHROPIC_GOOGLE_CLOUD_PROJECT/locations/global/workspaces/$ANTHROPIC_GOOGLE_CLOUD_WORKSPACE_ID/invoke/v1/dreams/$DREAM_ID \
    -H 'anthropic-version: 2026-10-21' \
    -H 'anthropic-beta: dreaming-2026-04-21' \
    -H "Authorization: Bearer $(gcloud auth application-default print-access-token)"
```

## Cancel a Dream

**POST** `/v1/dreams/{dream_id}/cancel`

Stop a `pending` or `running` dream.

The response shows `status` as `canceled`, unless the dream reached `completed` or `failed` first. `usage` can keep changing after the response. Canceling an already `canceled` dream returns it unchanged. Canceling a `completed` or `failed` dream returns a 400 error.

See the [Dreams guide](https://platform.claude.com/docs/en/managed-agents/dreams?sdk=http#cancel-a-dream) to learn more about canceling dreams.
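
Because a dream can finish while the cancel request is in flight, it helps to check both the HTTP code and the returned `status`. A minimal sketch, assuming the hypothetical function name `cancel_dream` and a simple `grep` in place of a JSON parser:

```bash
# Hypothetical helper: cancel a dream and print the status from the response.
# Usage: cancel_dream DREAM_ID
cancel_dream() {
  local response code
  # -w appends the HTTP status code on its own line after the body.
  response=$(curl -sS -w '\n%{http_code}' \
      "https://api.anthropic.com/v1/dreams/$1/cancel" \
      -X POST \
      -H 'Content-Length: 0' \
      -H 'anthropic-version: 2026-10-21' \
      -H 'anthropic-beta: dreaming-2026-04-21' \
      -H "Authorization: Bearer $ANTHROPIC_API_KEY") || return 1
  code=$(printf '%s\n' "$response" | tail -n 1)
  case "$code" in
    200)
      # Prints canceled, or completed/failed if the dream finished first.
      printf '%s\n' "$response" |
        grep -o '"status"[[:space:]]*:[[:space:]]*"[a-z]*"' | head -n 1 | cut -d '"' -f 4
      ;;
    400)
      echo "cancel rejected: the dream may already be completed or failed" >&2
      return 1
      ;;
    *)
      echo "unexpected HTTP status: $code" >&2
      return 1
      ;;
  esac
}
```

Retrying `cancel_dream "$DREAM_ID"` after a successful cancel is safe, because canceling a `canceled` dream returns it unchanged.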

### Path parameters

- `dream_id: string`

  The ID of the dream to cancel (`drm_...`).

### Headers

- `"anthropic-version": optional string`

  The version of the Claude API you want to use.

  Read more in [versioning and version history](https://platform.claude.com/docs/en/api/versioning?sdk=http).

- `"anthropic-beta": optional array of AnthropicBeta`

  This endpoint is in beta: requests must send `dreaming-2026-04-21` in this header.

  - `string`

  - `"computer-use-2024-10-22"`

  - `"computer-use-2025-01-24"`

  - `"output-128k-2025-02-19"`

  - `"mcp-client-2025-04-04"`

  - `"mcp-client-2025-11-20"`

  - `"dev-full-thinking-2025-05-14"`

  - `"interleaved-thinking-2025-05-14"`

  - `"code-execution-2025-05-22"`

  - `"context-1m-2025-08-07"`

  - `"context-management-2025-06-27"`

  - `"model-context-window-exceeded-2025-08-26"`

  - `"fast-mode-2026-02-01"`

  - `"output-300k-2026-03-24"`

  - `"user-profiles-2026-03-24"`

  - `"user-profiles-2026-08-18"`

  - `"user-profiles-2026-09-04"`

  - `"advisor-tool-2026-03-01"`

  - `"managed-agents-2026-04-01"`

  - `"dreaming-2026-04-21"`

  - `"thinking-token-count-2026-05-13"`

  - `"server-side-fallback-2026-06-01"`

  - `"server-side-fallback-2026-07-01"`

  - `"fallback-credit-2026-06-01"`

  - `"fallback-credit-2026-07-01"`

  - `"agent-memory-2026-07-22"`

  - `"mid-conversation-tool-changes-2026-07-01"`

  - `"compact-2026-01-12"`

  - `"computer-use-2025-11-24"`

  - `"mcp-tunnels-2026-06-22"`

  - `"structured-outputs-2025-11-13"`

  - `"task-budgets-2026-03-13"`

  - `"thinking-display-updates-2026-08-18"`

  - `"mid-conversation-output-config-2026-07-01"`

  - `"thinking-binding-controls-2026-08-01"`

  - `"mid-conversation-system-clear-at-2026-08-21"`

  - `"compact-2026-09-04"`

  - `"inline-tools-2026-09-15"`

  - `"mcp-client-2026-09-15"`

  - `"ce-plugins-2026-09-01"`

  - `"spend-limit-reads-2026-09-26"`

  - `"telemetry-destinations-2026-08-11"`

  - `"webhooks-2026-10-07"`

  - `"admin-user-sign-out-2026-10-08"`

  - `"message-threads-2026-08-12"`

  - `"analytics-usage-cost-2026-08-24"`

  - `"experimental-claude-tag-2026-10-21"`

  - `"admin-ip-allowlist-2026-10-22"`

  - `"ce-claude-code-managed-settings-2026-10-06"`

  - `"ce-connectors-2026-09-16"`

  - `"ce-project-tags-2026-10-09"`

  - `"efs-2026-10-01"`

  - `"google-managed-data-controls-2026-09-01"`

  - `"mcp-client-2026-11-21"`

  - `"platform-efs-attestation-2026-11-05"`

  - `"resumption-2026-10-08"`

  - `"thinking-display-titles-2026-12-01"`

  - `"user-profiles-billing-2026-10-01"`

- `"anthropic-workspace-id": optional string`

  Optional header to select the Workspace for this request. The value is a Workspace ID (for example, `wrkspc_011CZkZaBF1tNoB5wlCeusgy`).

  This header is needed only for credentials that can act on more than one Workspace. A credential that belongs to a specific Workspace may omit it; if sent, it must match that Workspace.

### Returns

- `BetaDream object`

  An asynchronous job that reads a memory store and past sessions, then writes a reorganized version of that memory store.

  By default, the dream writes its result to a new memory store and doesn't change the input memory store. With `output_behavior` set to `update_existing`, it writes its result into the input memory store instead.

  The Dreams API is in research preview: the request and response shapes are volatile and may change without the deprecation period that applies to stable endpoints.

  See the [Dreams guide](https://platform.claude.com/docs/en/managed-agents/dreams?sdk=http#how-it-works) for what a dream reads and produces.

  - `type: "dream"`

  - `id: string`

    The unique ID of the dream (`drm_...`).

  - `archived_at: string or null`

    When the dream was archived, as an RFC 3339 timestamp, or `null` if it hasn't been archived.

    format: date-time

  - `created_at: string`

    When the dream was created, as an RFC 3339 timestamp.

    Lists of dreams are sorted by this time, newest first.

    format: date-time

  - `ended_at: string or null`

    When the dream reached `completed`, `failed`, or `canceled`, as an RFC 3339 timestamp, or `null` if it is still `pending` or `running`.

    format: date-time

  - `error: BetaDreamErrorObject or null`

    Why the dream failed, or `null` if `status` isn't `failed`.

    - `type: string`

      A code for why the dream failed, such as `timeout` or `internal_error`.

      The [Dreams guide](https://platform.claude.com/docs/en/managed-agents/dreams?sdk=http#errors) lists common error codes and when they occur.

    - `message: string`

      A human-readable explanation of why the dream failed.

  - `inputs: array of BetaDreamInput`

    The sources that the dream reads, from the request that created it.

    - `BetaDreamMemoryStoreInput object`

      The memory store that a dream reads, given as an entry in `inputs`.

      With `output_behavior` set to `update_existing`, the dream writes its result into this memory store. Otherwise, the dream doesn't change it.

      - `type: "memory_store"`

      - `memory_store_id: string`

        The ID of the memory store for the dream to read (`memstore_...`).

        The memory store must be in the same workspace as the dream and must not be archived.

        minLength: 1

    - `BetaDreamSessionsInput object`

      The sessions that a dream reads, given as an entry in `inputs`.

      - `type: "sessions"`

      - `session_ids: array of string`

        The IDs of the sessions whose transcripts the dream reads (`sesn_...`).

        The list must contain 1 to 100 IDs, with no duplicates. Each session must be in the same workspace as the dream. Responses list the IDs in sorted order.

  - `instructions: string or null`

    The guidance given when the dream was created, or `null` if none was given.

  - `model: BetaDreamModelConfig`

    The model that runs the dream, as set in the request that created it.

    The dream uses this model for all of its work. The response always gives the model as an object, even if the request gave only a model ID.

    - `id: string`

      The ID of the model that runs the dream, as given in the request that created it.

      minLength: 1, maxLength: 256

    - `speed: optional "standard" or "fast"`

      How fast the model generates output for the dream. The value is always `standard`, even though the type also lists `fast`.

      - `"standard"`

      - `"fast"`

  - `output_behavior: BetaOutputBehavior`

    Where the dream writes its result, as set in the request that created the dream. If that request omitted `output_behavior`, the dream uses `create_new`.

    - `BetaOutputBehaviorCreateNew object`

      Write the result to a new memory store that starts as a copy of the input memory store. This is the default.

      The new memory store is in the same workspace as the dream. The dream doesn't change the input memory store.

      - `type: "create_new"`

    - `BetaOutputBehaviorUpdateExisting object`

      Write the result into the input memory store instead of a new memory store.

      The credential must be allowed to write memory stores, or the create request returns a 403 error. If another `update_existing` dream on the same memory store hasn't fully stopped, the create request returns a 409 error.

      - `type: "update_existing"`

      - `memory_store_id: string`

        The ID of the memory store for the dream to write its result to (`memstore_...`). It must be the memory store in the `memory_store` entry of `inputs`.

        minLength: 1

  - `outputs: array of BetaDreamOutput`

    The memory store that holds the dream's result, as a one-item array. Until the dream records that memory store, the array has no items.

    The array is empty while the dream is `pending` and for a short time after it starts `running`. It can stay empty if the dream fails or is canceled before then. The memory store holds the complete result only once `status` is `completed`.

    See the [Dreams guide](https://platform.claude.com/docs/en/managed-agents/dreams?sdk=http#use-the-output) for how to review and use the result.

    - `type: "memory_store"`

    - `memory_store_id: string`

      The ID of the memory store that the dream writes its result to (`memstore_...`).

      With `output_behavior` set to `create_new`, this is a new memory store. With `update_existing`, it is the input memory store.

  - `session_id: string or null`

    The ID of the session that runs the dream (`sesn_...`), or `null` if that session hasn't started.

    Stream that session's events to follow what the dream reads and writes.

    See the [Dreams guide](https://platform.claude.com/docs/en/managed-agents/dreams?sdk=http#watch-the-pipeline-run) for how to watch a running dream.

  - `status: BetaDreamStatus`

    Where a dream is in its lifecycle.

    `completed`, `failed`, and `canceled` are final: once a dream has one of these statuses, its status doesn't change again.

    See the [Dreams guide](https://platform.claude.com/docs/en/managed-agents/dreams?sdk=http#lifecycle) for what each status means.

    - `"pending"`

      The dream is waiting to start and hasn't read its inputs yet.

      `outputs` is empty and every `usage` count is zero.

    - `"running"`

      The dream is reading its inputs and writing its result.

      `usage` updates while the dream has this status.

    - `"completed"`

      The dream finished and its output memory store holds the complete result.

    - `"failed"`

      The dream stopped with an error, which `error` describes.

      If `outputs` references a memory store, that memory store keeps what the dream wrote before it stopped.

    - `"canceled"`

      A cancel request stopped the dream before it reached `completed` or `failed`.

      If `outputs` references a memory store, that memory store keeps what the dream wrote. `usage` can keep changing after the cancel.

  - `usage: BetaDreamUsage`

    The dream's token counts, which stop changing once its `status` is `completed` or `failed`. After a cancel, they can keep changing.

    - `cache_creation_input_tokens: number`

      The dream's input tokens that were written to the prompt cache, for both the 5-minute and 1-hour cache durations.

      format: int32

    - `cache_read_input_tokens: number`

      The dream's input tokens that were read from the prompt cache.

      format: int32

    - `input_tokens: number`

      The dream's input tokens that weren't read from or written to the prompt cache.

      format: int32

    - `output_tokens: number`

      The tokens that the model generated for the dream.

      format: int32
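
`input_tokens` excludes tokens read from or written to the prompt cache, so adding the three input counts should give the dream's total input. The sketch below computes that sum and checks whether the counts can still change. The names `total_input_tokens` and `usage_is_final` and the sample counts are hypothetical.

```bash
# Hypothetical helper: sum the three input counts from usage.
# Usage: total_input_tokens INPUT CACHE_CREATION CACHE_READ
total_input_tokens() {
  echo $(( $1 + $2 + $3 ))
}

# Hypothetical helper: succeed only if usage has stopped changing.
# canceled is a final status, but its usage counts can keep changing.
usage_is_final() {
  case "$1" in
    completed|failed) return 0 ;;
    *) return 1 ;;
  esac
}

total_input_tokens 100 20 30  # made-up counts; prints 150
```

Treat the counts in a cancel response as provisional, and get the dream again later if you need updated numbers.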

### Example

```bash
curl https://api.anthropic.com/v1/dreams/$DREAM_ID/cancel \
    -X POST \
    -H 'Content-Length: 0' \
    -H 'anthropic-version: 2026-10-21' \
    -H 'anthropic-beta: dreaming-2026-04-21' \
    -H "Authorization: Bearer $ANTHROPIC_API_KEY"
```

#### Response (200)

```json
{
  "id": "id",
  "archived_at": "2019-12-27T18:11:19.117Z",
  "created_at": "2019-12-27T18:11:19.117Z",
  "ended_at": "2019-12-27T18:11:19.117Z",
  "error": {
    "message": "message",
    "type": "type"
  },
  "inputs": [
    {
      "memory_store_id": "x",
      "type": "memory_store"
    }
  ],
  "instructions": "instructions",
  "model": {
    "id": "x",
    "speed": "standard"
  },
  "output_behavior": {
    "type": "create_new"
  },
  "outputs": [
    {
      "memory_store_id": "memory_store_id",
      "type": "memory_store"
    }
  ],
  "session_id": "session_id",
  "status": "pending",
  "type": "dream",
  "usage": {
    "cache_creation_input_tokens": 0,
    "cache_read_input_tokens": 0,
    "input_tokens": 0,
    "output_tokens": 0
  }
}
```

### Example (Claude Platform on AWS)

```bash
curl https://aws-external-anthropic.$AWS_REGION.api.aws/v1/dreams/$DREAM_ID/cancel \
    -X POST \
    -H 'anthropic-version: 2026-10-21' \
    -H 'anthropic-beta: dreaming-2026-04-21' \
    --aws-sigv4 "aws:amz:$AWS_REGION:aws-external-anthropic" \
    --user "$AWS_ACCESS_KEY_ID:$AWS_SECRET_ACCESS_KEY" \
    -H "x-amz-security-token: $AWS_SESSION_TOKEN" \
    -H "anthropic-workspace-id: $ANTHROPIC_AWS_WORKSPACE_ID"
```

### Example (Google Cloud, Anthropic managed)

```bash
curl https://claude.googleapis.com/v1/projects/$ANTHROPIC_GOOGLE_CLOUD_PROJECT/locations/global/workspaces/$ANTHROPIC_GOOGLE_CLOUD_WORKSPACE_ID/invoke/v1/dreams/$DREAM_ID/cancel \
    -X POST \
    -H 'Content-Length: 0' \
    -H 'anthropic-version: 2026-10-21' \
    -H 'anthropic-beta: dreaming-2026-04-21' \
    -H "Authorization: Bearer $(gcloud auth application-default print-access-token)"
```

## Archive a Dream

**POST** `/v1/dreams/{dream_id}/archive`

Hide a `completed`, `failed`, or `canceled` dream from the default list of dreams.

Archiving a `pending` or `running` dream returns a 400 error, so cancel it first. Archiving an already archived dream returns it unchanged. Archiving can't be undone, but you can still get an archived dream by ID.

See the [Dreams guide](https://platform.claude.com/docs/en/managed-agents/dreams?sdk=http#archive-a-dream) to learn more about archiving dreams.
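
A minimal sketch of the cancel-then-archive sequence. The function names `dreams_api` and `cancel_and_archive` are hypothetical, `Content-Length: 0` is sent on the POST calls as in the cancel and archive examples, and the `grep` extraction stands in for a JSON parser.

```bash
# Hypothetical helper: send a request with no body to /v1/dreams/PATH.
# Usage: dreams_api METHOD PATH [CURL_ARGS...]
dreams_api() {
  # Extra arguments, such as Content-Length: 0 on the POST calls, go to curl.
  curl -sS --fail -X "$1" "https://api.anthropic.com/v1/dreams/$2" \
      "${@:3}" \
      -H 'anthropic-version: 2026-10-21' \
      -H 'anthropic-beta: dreaming-2026-04-21' \
      -H "Authorization: Bearer $ANTHROPIC_API_KEY"
}

# Hypothetical helper: cancel the dream if it is still active, then archive it.
# Usage: cancel_and_archive DREAM_ID
cancel_and_archive() {
  local state
  state=$(dreams_api GET "$1" |
    grep -o '"status"[[:space:]]*:[[:space:]]*"[a-z]*"' | head -n 1 | cut -d '"' -f 4)
  case "$state" in
    pending|running)
      # Ignore a failed cancel: the dream may have finished since the GET.
      dreams_api POST "$1/cancel" -H 'Content-Length: 0' > /dev/null || true
      ;;
    completed|failed|canceled) ;;  # already final, nothing to cancel
    *) echo "unexpected status: $state" >&2; return 1 ;;
  esac
  dreams_api POST "$1/archive" -H 'Content-Length: 0'
}
```

If the cancel call fails for another reason and the dream is still active, the archive call returns a 400 error and the function exits non-zero.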

### Path parameters

- `dream_id: string`

  The ID of the dream to archive (`drm_...`).

### Headers

- `"anthropic-version": optional string`

  The version of the Claude API you want to use.

  Read more in [versioning and version history](https://platform.claude.com/docs/en/api/versioning?sdk=http).

- `"anthropic-beta": optional array of AnthropicBeta`

  This endpoint is in beta: requests must send `dreaming-2026-04-21` in this header.

  - `string`

  - `"computer-use-2024-10-22"`

  - `"computer-use-2025-01-24"`

  - `"output-128k-2025-02-19"`

  - `"mcp-client-2025-04-04"`

  - `"mcp-client-2025-11-20"`

  - `"dev-full-thinking-2025-05-14"`

  - `"interleaved-thinking-2025-05-14"`

  - `"code-execution-2025-05-22"`

  - `"context-1m-2025-08-07"`

  - `"context-management-2025-06-27"`

  - `"model-context-window-exceeded-2025-08-26"`

  - `"fast-mode-2026-02-01"`

  - `"output-300k-2026-03-24"`

  - `"user-profiles-2026-03-24"`

  - `"user-profiles-2026-08-18"`

  - `"user-profiles-2026-09-04"`

  - `"advisor-tool-2026-03-01"`

  - `"managed-agents-2026-04-01"`

  - `"dreaming-2026-04-21"`

  - `"thinking-token-count-2026-05-13"`

  - `"server-side-fallback-2026-06-01"`

  - `"server-side-fallback-2026-07-01"`

  - `"fallback-credit-2026-06-01"`

  - `"fallback-credit-2026-07-01"`

  - `"agent-memory-2026-07-22"`

  - `"mid-conversation-tool-changes-2026-07-01"`

  - `"compact-2026-01-12"`

  - `"computer-use-2025-11-24"`

  - `"mcp-tunnels-2026-06-22"`

  - `"structured-outputs-2025-11-13"`

  - `"task-budgets-2026-03-13"`

  - `"thinking-display-updates-2026-08-18"`

  - `"mid-conversation-output-config-2026-07-01"`

  - `"thinking-binding-controls-2026-08-01"`

  - `"mid-conversation-system-clear-at-2026-08-21"`

  - `"compact-2026-09-04"`

  - `"inline-tools-2026-09-15"`

  - `"mcp-client-2026-09-15"`

  - `"ce-plugins-2026-09-01"`

  - `"spend-limit-reads-2026-09-26"`

  - `"telemetry-destinations-2026-08-11"`

  - `"webhooks-2026-10-07"`

  - `"admin-user-sign-out-2026-10-08"`

  - `"message-threads-2026-08-12"`

  - `"analytics-usage-cost-2026-08-24"`

  - `"experimental-claude-tag-2026-10-21"`

  - `"admin-ip-allowlist-2026-10-22"`

  - `"ce-claude-code-managed-settings-2026-10-06"`

  - `"ce-connectors-2026-09-16"`

  - `"ce-project-tags-2026-10-09"`

  - `"efs-2026-10-01"`

  - `"google-managed-data-controls-2026-09-01"`

  - `"mcp-client-2026-11-21"`

  - `"platform-efs-attestation-2026-11-05"`

  - `"resumption-2026-10-08"`

  - `"thinking-display-titles-2026-12-01"`

  - `"user-profiles-billing-2026-10-01"`

- `"anthropic-workspace-id": optional string`

  Optional header to select the Workspace for this request. The value is a Workspace ID (for example, `wrkspc_011CZkZaBF1tNoB5wlCeusgy`).

  This header is needed only for credentials that can act on more than one Workspace. A credential that belongs to a specific Workspace may omit it; if sent, it must match that Workspace.

### Returns

- `BetaDream object`

  An asynchronous job that reads a memory store and past sessions, then writes a reorganized version of that memory store.

  By default, the dream writes its result to a new memory store and doesn't change the input memory store. With `output_behavior` set to `update_existing`, it writes its result into the input memory store instead.

  The Dreams API is in research preview: the request and response shapes are volatile and may change without the deprecation period that applies to stable endpoints.

  See the [Dreams guide](https://platform.claude.com/docs/en/managed-agents/dreams?sdk=http#how-it-works) for what a dream reads and produces.

  - `type: "dream"`

  - `id: string`

    The unique ID of the dream (`drm_...`).

  - `archived_at: string or null`

    When the dream was archived, as an RFC 3339 timestamp, or `null` if it hasn't been archived.

    format: date-time

  - `created_at: string`

    When the dream was created, as an RFC 3339 timestamp.

    Lists of dreams are sorted by this time, newest first.

    format: date-time

  - `ended_at: string or null`

    When the dream reached `completed`, `failed`, or `canceled`, as an RFC 3339 timestamp, or `null` if it is still `pending` or `running`.

    format: date-time

  - `error: BetaDreamErrorObject or null`

    Why the dream failed, or `null` if `status` isn't `failed`.

    - `type: string`

      A code for why the dream failed, such as `timeout` or `internal_error`.

      The [Dreams guide](https://platform.claude.com/docs/en/managed-agents/dreams?sdk=http#errors) lists common error codes and when they occur.

    - `message: string`

      A human-readable explanation of why the dream failed.

  - `inputs: array of BetaDreamInput`

    The sources that the dream reads, from the request that created it.

    - `BetaDreamMemoryStoreInput object`

      The memory store that a dream reads, given as an entry in `inputs`.

      With `output_behavior` set to `update_existing`, the dream writes its result into this memory store. Otherwise, the dream doesn't change it.

      - `type: "memory_store"`

      - `memory_store_id: string`

        The ID of the memory store for the dream to read (`memstore_...`).

        The memory store must be in the same workspace as the dream and must not be archived.

        minLength: 1

    - `BetaDreamSessionsInput object`

      The sessions that a dream reads, given as an entry in `inputs`.

      - `type: "sessions"`

      - `session_ids: array of string`

        The IDs of the sessions whose transcripts the dream reads (`sesn_...`).

        The list must contain 1 to 100 IDs, with no duplicates. Each session must be in the same workspace as the dream. Responses list the IDs in sorted order.

  - `instructions: string or null`

    The guidance given when the dream was created, or `null` if none was given.

  - `model: BetaDreamModelConfig`

    The model that runs the dream, as set in the request that created it.

    The dream uses this model for all of its work. The response always gives the model as an object, even if the request gave only a model ID.

    - `id: string`

      The ID of the model that runs the dream, as given in the request that created it.

      minLength: 1, maxLength: 256

    - `speed: optional "standard" or "fast"`

      How fast the model generates output for the dream. The value is always `standard`, even though the type also lists `fast`.

      - `"standard"`

      - `"fast"`

  - `output_behavior: BetaOutputBehavior`

    Where the dream writes its result, as set in the request that created the dream. If that request omitted `output_behavior`, the dream uses `create_new`.

    - `BetaOutputBehaviorCreateNew object`

      Write the result to a new memory store that starts as a copy of the input memory store. This is the default.

      The new memory store is in the same workspace as the dream. The dream doesn't change the input memory store.

      - `type: "create_new"`

    - `BetaOutputBehaviorUpdateExisting object`

      Write the result into the input memory store instead of a new memory store.

      The credential must be allowed to write memory stores, or the request returns a 403 error. If another `update_existing` dream on the same memory store hasn't fully stopped, the request returns a 409 error.

      - `type: "update_existing"`

      - `memory_store_id: string`

        The ID of the memory store for the dream to write its result to (`memstore_...`). It must match the `memory_store_id` in the `memory_store` entry of `inputs`.

        minLength: 1

  - `outputs: array of BetaDreamOutput`

    A one-item array that references the memory store holding the dream's result, or an empty array until the dream records that memory store.

    The array is empty while the dream is `pending` and for a short time after it starts `running`. It can stay empty if the dream fails or is canceled before then. The memory store holds the complete result only once `status` is `completed`.

    See the [Dreams guide](https://platform.claude.com/docs/en/managed-agents/dreams?sdk=http#use-the-output) for how to review and use the result.

    - `type: "memory_store"`

    - `memory_store_id: string`

      The ID of the memory store that the dream writes its result to (`memstore_...`).

      With `output_behavior` set to `create_new`, this is a new memory store. With `update_existing`, it is the input memory store.

  - `session_id: string or null`

    The ID of the session that runs the dream (`sesn_...`), or `null` if that session hasn't started.

    Stream that session's events to follow what the dream reads and writes.

    See the [Dreams guide](https://platform.claude.com/docs/en/managed-agents/dreams?sdk=http#watch-the-pipeline-run) for how to watch a running dream.

  - `status: BetaDreamStatus`

    Where a dream is in its lifecycle.

    `completed`, `failed`, and `canceled` are final: once a dream has one of these statuses, its status doesn't change again.

    See the [Dreams guide](https://platform.claude.com/docs/en/managed-agents/dreams?sdk=http#lifecycle) for what each status means.

    - `"pending"`

      The dream is waiting to start and hasn't read its inputs yet.

      `outputs` is empty and every `usage` count is zero.

    - `"running"`

      The dream is reading its inputs and writing its result.

      `usage` updates while the dream has this status.

    - `"completed"`

      The dream finished and its output memory store holds the complete result.

    - `"failed"`

      The dream stopped with an error, which `error` describes.

      If `outputs` references a memory store, that memory store keeps what the dream wrote before it stopped.

    - `"canceled"`

      A cancel request stopped the dream before it reached `completed` or `failed`.

      If `outputs` references a memory store, that memory store keeps what the dream wrote. `usage` can keep changing after the cancel.

  - `usage: BetaDreamUsage`

    The dream's token counts, which stop changing once its `status` is `completed` or `failed`. After a cancel, they can keep changing.

    - `cache_creation_input_tokens: number`

      The dream's input tokens that were written to the prompt cache, for both the 5-minute and 1-hour cache durations.

      format: int32

    - `cache_read_input_tokens: number`

      The dream's input tokens that were read from the prompt cache.

      format: int32

    - `input_tokens: number`

      The dream's input tokens that weren't read from or written to the prompt cache.

      format: int32

    - `output_tokens: number`

      The tokens that the model generated for the dream.

      format: int32

### Example

```bash
curl https://api.anthropic.com/v1/dreams/$DREAM_ID/archive \
    -X POST \
    -H 'Content-Length: 0' \
    -H 'anthropic-version: 2026-10-21' \
    -H 'anthropic-beta: dreaming-2026-04-21' \
    -H "Authorization: Bearer $ANTHROPIC_API_KEY"
```

#### Response (200)

```json
{
  "id": "id",
  "archived_at": "2019-12-27T18:11:19.117Z",
  "created_at": "2019-12-27T18:11:19.117Z",
  "ended_at": "2019-12-27T18:11:19.117Z",
  "error": {
    "message": "message",
    "type": "type"
  },
  "inputs": [
    {
      "memory_store_id": "x",
      "type": "memory_store"
    }
  ],
  "instructions": "instructions",
  "model": {
    "id": "x",
    "speed": "standard"
  },
  "output_behavior": {
    "type": "create_new"
  },
  "outputs": [
    {
      "memory_store_id": "memory_store_id",
      "type": "memory_store"
    }
  ],
  "session_id": "session_id",
  "status": "pending",
  "type": "dream",
  "usage": {
    "cache_creation_input_tokens": 0,
    "cache_read_input_tokens": 0,
    "input_tokens": 0,
    "output_tokens": 0
  }
}
```
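
A script can confirm that the archive took effect by checking that `archived_at` is no longer `null`. This is a minimal sketch: the URL and headers come from the curl example in this section, while `archive_dream` and `is_archived` are hypothetical helper names, and the `grep` match is a simple stand-in for a full JSON parser.

```bash
# Hypothetical helper: archive the dream whose ID is $1 and print the response.
# --fail makes curl exit non-zero when the HTTP status is 400 or above.
archive_dream() {
  curl -sS --fail "https://api.anthropic.com/v1/dreams/$1/archive" \
    -X POST \
    -H 'Content-Length: 0' \
    -H 'anthropic-version: 2026-10-21' \
    -H 'anthropic-beta: dreaming-2026-04-21' \
    -H "Authorization: Bearer $ANTHROPIC_API_KEY"
}

# Hypothetical helper: read a dream object on stdin and succeed when
# archived_at holds a string (a timestamp) rather than null.
# Assumption: the key and its value are on the same line.
is_archived() {
  grep -Eq '"archived_at"[[:space:]]*:[[:space:]]*"'
}
```

For example, `archive_dream "$DREAM_ID" | is_archived && echo archived`.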

### Example (Claude Platform on AWS)

```bash
curl https://aws-external-anthropic.$AWS_REGION.api.aws/v1/dreams/$DREAM_ID/archive \
    -X POST \
    -H 'anthropic-version: 2026-10-21' \
    -H 'anthropic-beta: dreaming-2026-04-21' \
    --aws-sigv4 "aws:amz:$AWS_REGION:aws-external-anthropic" \
    --user "$AWS_ACCESS_KEY_ID:$AWS_SECRET_ACCESS_KEY" \
    -H "x-amz-security-token: $AWS_SESSION_TOKEN" \
    -H "anthropic-workspace-id: $ANTHROPIC_AWS_WORKSPACE_ID"
```

### Example (Google Cloud, Anthropic managed)

```bash
curl https://claude.googleapis.com/v1/projects/$ANTHROPIC_GOOGLE_CLOUD_PROJECT/locations/global/workspaces/$ANTHROPIC_GOOGLE_CLOUD_WORKSPACE_ID/invoke/v1/dreams/$DREAM_ID/archive \
    -X POST \
    -H 'Content-Length: 0' \
    -H 'anthropic-version: 2026-10-21' \
    -H 'anthropic-beta: dreaming-2026-04-21' \
    -H "Authorization: Bearer $(gcloud auth application-default print-access-token)"
```

## Domain types

### Beta Dream

- `BetaDream object`

  An asynchronous job that reads a memory store and past sessions, then writes a reorganized version of that memory store.

  By default, the dream writes its result to a new memory store and doesn't change the input memory store. With `output_behavior` set to `update_existing`, it writes its result into the input memory store instead.

  The Dreams API is in research preview: the request and response shapes are volatile and may change without the deprecation period that applies to stable endpoints.

  See the [Dreams guide](https://platform.claude.com/docs/en/managed-agents/dreams?sdk=http#how-it-works) for what a dream reads and produces.

  - `type: "dream"`

  - `id: string`

    The unique ID of the dream (`drm_...`).

  - `archived_at: string or null`

    When the dream was archived, in RFC 3339 format, or `null` if it hasn't been archived.

    format: date-time

  - `created_at: string`

    When the dream was created, in RFC 3339 format.

    Lists of dreams are sorted by this time, newest first.

    format: date-time

  - `ended_at: string or null`

    When the dream reached `completed`, `failed`, or `canceled`, in RFC 3339 format, or `null` if it is still `pending` or `running`.

    format: date-time

  - `error: BetaDreamErrorObject or null`

    Why the dream failed, or `null` if `status` isn't `failed`.

    - `type: string`

      A code for why the dream failed, such as `timeout` or `internal_error`.

      The [Dreams guide](https://platform.claude.com/docs/en/managed-agents/dreams?sdk=http#errors) lists common error codes and when they occur.

    - `message: string`

      A human-readable explanation of why the dream failed.

  - `inputs: array of BetaDreamInput`

    The sources that the dream reads, from the request that created it.

    - `BetaDreamMemoryStoreInput object`

      The memory store that a dream reads, given as an entry in `inputs`.

      With `output_behavior` set to `update_existing`, the dream writes its result into this memory store. Otherwise, the dream doesn't change it.

      - `type: "memory_store"`

      - `memory_store_id: string`

        The ID of the memory store for the dream to read (`memstore_...`).

        The memory store must be in the same workspace as the dream and must not be archived.

        minLength: 1

    - `BetaDreamSessionsInput object`

      The sessions that a dream reads, given as an entry in `inputs`.

      - `type: "sessions"`

      - `session_ids: array of string`

        The IDs of the sessions whose transcripts the dream reads (`sesn_...`).

        Give 1 to 100 IDs, with no duplicates. Each session must be in the same workspace as the dream. Responses list the IDs in sorted order.

  - `instructions: string or null`

    The guidance given when the dream was created, or `null` if none was given.

  - `model: BetaDreamModelConfig`

    The model that runs a dream, from the request that created it.

    The dream uses this model for all of its work. The response always gives the model as an object, even if the request gave only a model ID.

    - `id: string`

      The ID of the model that runs the dream, as given in the request that created it.

      minLength: 1, maxLength: 256

    - `speed: optional "standard" or "fast"`

      How fast the model generates output for the dream. Always `standard`, because dreams don't accept `fast`.

      - `"standard"`

      - `"fast"`

  - `output_behavior: BetaOutputBehavior`

    Where the dream writes its result, as set in the request that created the dream. If that request left out `output_behavior`, the dream uses the `create_new` behavior.

    - `BetaOutputBehaviorCreateNew object`

      Write the result to a new memory store that starts as a copy of the input memory store. This is the default.

      The new memory store is in the same workspace as the dream. The dream doesn't change the input memory store.

      - `type: "create_new"`

    - `BetaOutputBehaviorUpdateExisting object`

      Write the result into the input memory store instead of a new memory store.

      The credential must be allowed to write memory stores, or the request returns a 403 error. If another `update_existing` dream on the same memory store hasn't fully stopped, the request returns a 409 error.

      - `type: "update_existing"`

      - `memory_store_id: string`

        The ID of the memory store for the dream to write its result to (`memstore_...`). It must match the `memory_store_id` in the `memory_store` entry of `inputs`.

        minLength: 1

  - `outputs: array of BetaDreamOutput`

    A one-item array that references the memory store holding the dream's result, or an empty array until the dream records that memory store.

    The array is empty while the dream is `pending` and for a short time after it starts `running`. It can stay empty if the dream fails or is canceled before then. The memory store holds the complete result only once `status` is `completed`.

    See the [Dreams guide](https://platform.claude.com/docs/en/managed-agents/dreams?sdk=http#use-the-output) for how to review and use the result.

    - `type: "memory_store"`

    - `memory_store_id: string`

      The ID of the memory store that the dream writes its result to (`memstore_...`).

      With `output_behavior` set to `create_new`, this is a new memory store. With `update_existing`, it is the input memory store.

  - `session_id: string or null`

    The ID of the session that runs the dream (`sesn_...`), or `null` if that session hasn't started.

    Stream that session's events to follow what the dream reads and writes.

    See the [Dreams guide](https://platform.claude.com/docs/en/managed-agents/dreams?sdk=http#watch-the-pipeline-run) for how to watch a running dream.

  - `status: BetaDreamStatus`

    Where a dream is in its lifecycle.

    `completed`, `failed`, and `canceled` are final: once a dream has one of these statuses, its status doesn't change again.

    See the [Dreams guide](https://platform.claude.com/docs/en/managed-agents/dreams?sdk=http#lifecycle) for what each status means.

    - `"pending"`

      The dream is waiting to start and hasn't read its inputs yet.

      `outputs` is empty and every `usage` count is zero.

    - `"running"`

      The dream is reading its inputs and writing its result.

      `usage` updates while the dream has this status.

    - `"completed"`

      The dream finished and its output memory store holds the complete result.

    - `"failed"`

      The dream stopped with an error, which `error` describes.

      If `outputs` references a memory store, that memory store keeps what the dream wrote before it stopped.

    - `"canceled"`

      A cancel request stopped the dream before it reached `completed` or `failed`.

      If `outputs` references a memory store, that memory store keeps what the dream wrote. `usage` can keep changing after the cancel.

  - `usage: BetaDreamUsage`

    The dream's token counts, which stop changing once its `status` is `completed` or `failed`. After a cancel, they can keep changing.

    - `cache_creation_input_tokens: number`

      The dream's input tokens that were written to the prompt cache, for both the 5-minute and 1-hour cache durations.

      format: int32

    - `cache_read_input_tokens: number`

      The dream's input tokens that were read from the prompt cache.

      format: int32

    - `input_tokens: number`

      The dream's input tokens that weren't read from or written to the prompt cache.

      format: int32

    - `output_tokens: number`

      The tokens that the model generated for the dream.

      format: int32
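
A non-empty `outputs` array doesn't mean the result is ready, so a client has to read `outputs` and `status` together. The sketch below combines the two fields under the rules described for them. The function name `result_state` and the labels it prints are hypothetical and not part of the API.

```bash
# Hypothetical helper: classify a dream's result.
#   $1 = the dream's status
#   $2 = memory_store_id from outputs, or an empty string if outputs is empty
result_state() {
  if [ -z "${2:-}" ]; then
    echo none              # no output memory store has been recorded
    return 0
  fi
  case $1 in
    completed) echo complete ;;       # the store holds the complete result
    failed|canceled) echo partial ;;  # the store keeps what the dream wrote
    *) echo in_progress ;;            # the dream is still writing
  esac
}

result_state running ''                  # prints "none"
result_state failed memstore_example     # prints "partial" (placeholder ID)
result_state completed memstore_example  # prints "complete" (placeholder ID)
```

Assuming `jq` is available, `jq -r '.outputs[0].memory_store_id // ""'` extracts the second argument from a dream object.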

### Beta Dream Error Object

- `BetaDreamErrorObject object`

  Failure details for a dream whose `status` is `failed`.

  - `type: string`

    A code for why the dream failed, such as `timeout` or `internal_error`.

    The [Dreams guide](https://platform.claude.com/docs/en/managed-agents/dreams?sdk=http#errors) lists common error codes and when they occur.

  - `message: string`

    A human-readable explanation of why the dream failed.

### Beta Dream Input

- `BetaDreamInput = BetaDreamMemoryStoreInput or BetaDreamSessionsInput`

  A source that a dream reads: either a memory store or a set of sessions.

  - `BetaDreamMemoryStoreInput object`

    The memory store that a dream reads, given as an entry in `inputs`.

    With `output_behavior` set to `update_existing`, the dream writes its result into this memory store. Otherwise, the dream doesn't change it.

    - `type: "memory_store"`

    - `memory_store_id: string`

      The ID of the memory store for the dream to read (`memstore_...`).

      The memory store must be in the same workspace as the dream and must not be archived.

      minLength: 1

  - `BetaDreamSessionsInput object`

    The sessions that a dream reads, given as an entry in `inputs`.

    - `type: "sessions"`

    - `session_ids: array of string`

      The IDs of the sessions whose transcripts the dream reads (`sesn_...`).

      Give 1 to 100 IDs, with no duplicates. Each session must be in the same workspace as the dream. Responses list the IDs in sorted order.
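
The two variants sit side by side in one `inputs` array, distinguished by `type`. A minimal sketch of building that array follows, assuming one `memory_store` entry plus one `sessions` entry and IDs that need no JSON escaping. The name `build_inputs` and the example IDs are hypothetical.

```bash
# Hypothetical helper: print an inputs array as JSON.
#   $1   = memory store ID
#   rest = session IDs
# Assumption: the IDs contain no characters that need JSON escaping.
build_inputs() {
  store_id=$1
  shift
  ids=''
  for id in "$@"; do
    # Add a comma before every ID except the first.
    ids="${ids:+$ids,}\"$id\""
  done
  printf '[{"type":"memory_store","memory_store_id":"%s"},{"type":"sessions","session_ids":[%s]}]\n' \
    "$store_id" "$ids"
}

# Placeholder IDs, for illustration only.
build_inputs memstore_example sesn_a sesn_b
```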

### Beta Dream Memory Store Input

- `BetaDreamMemoryStoreInput object`

  The memory store that a dream reads, given as an entry in `inputs`.

  With `output_behavior` set to `update_existing`, the dream writes its result into this memory store. Otherwise, the dream doesn't change it.

  - `type: "memory_store"`

  - `memory_store_id: string`

    The ID of the memory store for the dream to read (`memstore_...`).

    The memory store must be in the same workspace as the dream and must not be archived.

    minLength: 1

### Beta Dream Memory Store Output

- `BetaDreamMemoryStoreOutput object`

  The memory store that holds a dream's result, as an entry in `outputs`.

  - `type: "memory_store"`

  - `memory_store_id: string`

    The ID of the memory store that the dream writes its result to (`memstore_...`).

    With `output_behavior` set to `create_new`, this is a new memory store. With `update_existing`, it is the input memory store.

### Beta Dream Model Config

- `BetaDreamModelConfig object`

  The model that runs a dream, from the request that created it.

  The dream uses this model for all of its work. The response always gives the model as an object, even if the request gave only a model ID.

  - `id: string`

    The ID of the model that runs the dream, as given in the request that created it.

    minLength: 1, maxLength: 256

  - `speed: optional "standard" or "fast"`

    How fast the model generates output for the dream. Always `standard`, because dreams don't accept `fast`.

    - `"standard"`

    - `"fast"`

### Beta Dream Model Config Param

- `BetaDreamModelConfigParam object`

  The object form of `model` in a request to create a dream.

  - `id: string`

    The ID of the model to run the dream with.

    The ID can be 1 to 256 characters long.

    The [Availability section of the Dreams guide](https://platform.claude.com/docs/en/managed-agents/dreams?sdk=http#feature-availability) lists the supported models.

    minLength: 1, maxLength: 256

  - `speed: optional "standard" or "fast" or null`

    How fast the model generates output for the dream. Defaults to `standard`.

    Dreams accept only `standard`.

    - `"standard"`

    - `"fast"`
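
Both constraints on the object form, the ID length and the `standard` speed, can be applied before sending a request. In this sketch, `model_param` is a hypothetical helper and `example-model` is a placeholder rather than a supported model ID. It doesn't check whether the model is supported.

```bash
# Hypothetical helper: print the object form of model for a create request.
# Assumption: the model ID needs no JSON escaping.
model_param() {
  if [ "${#1}" -lt 1 ] || [ "${#1}" -gt 256 ]; then
    echo 'model ID must be 1 to 256 characters long' >&2
    return 1
  fi
  # Dreams accept only the standard speed, so it is fixed here.
  printf '{"id":"%s","speed":"standard"}\n' "$1"
}

model_param example-model  # prints {"id":"example-model","speed":"standard"}
```

Because `speed` defaults to `standard`, leaving it out has the same effect.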

### Beta Dream Output

- `BetaDreamOutput object`

  An entry in a dream's `outputs` that references the memory store holding its result.

  - `type: "memory_store"`

  - `memory_store_id: string`

    The ID of the memory store that the dream writes its result to (`memstore_...`).

    With `output_behavior` set to `create_new`, this is a new memory store. With `update_existing`, it is the input memory store.

### Beta Dream Sessions Input

- `BetaDreamSessionsInput object`

  The sessions that a dream reads, given as an entry in `inputs`.

  - `type: "sessions"`

  - `session_ids: array of string`

    The IDs of the sessions whose transcripts the dream reads (`sesn_...`).

    Give 1 to 100 IDs, with no duplicates. Each session must be in the same workspace as the dream. Responses list the IDs in sorted order.
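
The count and uniqueness rules for `session_ids` are easy to check on the client. A minimal sketch follows, where `valid_session_ids` is a hypothetical name and the IDs are placeholders. It doesn't check the workspace rule, which depends on data that the IDs alone don't carry.

```bash
# Hypothetical helper: succeed when the arguments are 1 to 100 unique IDs.
valid_session_ids() {
  if [ "$#" -lt 1 ] || [ "$#" -gt 100 ]; then
    return 1
  fi
  # After sorting, uniq -d prints one copy of each repeated line.
  [ -z "$(printf '%s\n' "$@" | sort | uniq -d)" ]
}

valid_session_ids sesn_a sesn_b && echo ok         # prints "ok"
valid_session_ids sesn_a sesn_a || echo rejected   # prints "rejected"
```

Because responses list the IDs in sorted order, compare them with the request as a set rather than by position.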

### Beta Dream Status

- `BetaDreamStatus = "pending" or "running" or "completed" or 2 more`

  Where a dream is in its lifecycle.

  `completed`, `failed`, and `canceled` are final: once a dream has one of these statuses, its status doesn't change again.

  See the [Dreams guide](https://platform.claude.com/docs/en/managed-agents/dreams?sdk=http#lifecycle) for what each status means.

  - `"pending"`

    The dream is waiting to start and hasn't read its inputs yet.

    `outputs` is empty and every `usage` count is zero.

  - `"running"`

    The dream is reading its inputs and writing its result.

    `usage` updates while the dream has this status.

  - `"completed"`

    The dream finished and its output memory store holds the complete result.

  - `"failed"`

    The dream stopped with an error, which `error` describes.

    If `outputs` references a memory store, that memory store keeps what the dream wrote before it stopped.

  - `"canceled"`

    A cancel request stopped the dream before it reached `completed` or `failed`.

    If `outputs` references a memory store, that memory store keeps what the dream wrote. `usage` can keep changing after the cancel.
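
Because the three final statuses never change, a client can poll until it sees one of them. This is a sketch under stated assumptions: the `GET /v1/dreams/{id}` URL, the availability of `jq`, the 30-second interval, and all function and variable names are assumptions made for illustration.

```bash
# Succeed when $1 is one of the final statuses.
is_final_status() {
  case $1 in
    completed|failed|canceled) return 0 ;;
    *) return 1 ;;
  esac
}

# Hypothetical helper: print the status of dream $1.
# Assumptions: the dream is retrieved with GET at this URL, and jq is installed.
get_dream_status() {
  body=$(curl -sS --fail "https://api.anthropic.com/v1/dreams/$1" \
    -H 'anthropic-version: 2026-10-21' \
    -H 'anthropic-beta: dreaming-2026-04-21' \
    -H "Authorization: Bearer $ANTHROPIC_API_KEY") || return 1
  printf '%s' "$body" | jq -r '.status'
}

# Hypothetical helper: poll until the status is final, then print it.
# Gives up with a non-zero exit status if a request fails.
wait_for_dream() {
  while :; do
    dream_status=$(get_dream_status "$1") || return 1
    if is_final_status "$dream_status"; then
      printf '%s\n' "$dream_status"
      return 0
    fi
    sleep "${POLL_SECONDS:-30}"  # assumed interval, adjust as needed
  done
}
```

For example, `wait_for_dream "$DREAM_ID"` prints `completed`, `failed`, or `canceled` once the dream ends.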

### Beta Dream Usage

- `BetaDreamUsage object`

  The tokens that a dream has used so far.

  The counts are zero while the dream is `pending` and update while it is `running`. They can keep changing after a cancel.

  See the [Dreams guide](https://platform.claude.com/docs/en/managed-agents/dreams?sdk=http#billing) for how dreams are billed. See the [prompt caching guide](https://platform.claude.com/docs/en/build-with-claude/prompt-caching?sdk=http#tracking-cache-performance) for how the input token counts add up.

  - `cache_creation_input_tokens: number`

    The dream's input tokens that were written to the prompt cache, for both the 5-minute and 1-hour cache durations.

    format: int32

  - `cache_read_input_tokens: number`

    The dream's input tokens that were read from the prompt cache.

    format: int32

  - `input_tokens: number`

    The dream's input tokens that weren't read from or written to the prompt cache.

    format: int32

  - `output_tokens: number`

    The tokens that the model generated for the dream.

    format: int32
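
`input_tokens` leaves out tokens that were read from or written to the cache, so on its own it understates how much input the dream processed. Going by the field definitions, the three input counts can be added to get a total. The sketch uses a hypothetical `total_input_tokens` helper and made-up counts, and it says nothing about billing.

```bash
# Hypothetical helper: add the three input token counts.
#   $1 = cache_creation_input_tokens
#   $2 = cache_read_input_tokens
#   $3 = input_tokens
total_input_tokens() {
  echo $(( $1 + $2 + $3 ))
}

# Made-up counts, for illustration only.
total_input_tokens 1200 50000 300  # prints 51500
```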

### Beta Dreaming Error Object

- `BetaDreamingErrorObject = BetaInvalidRequestErrorObject or BetaAuthenticationErrorObject or BetaBillingErrorObject or 7 more`

  - `BetaInvalidRequestErrorObject object`

    - `type: "invalid_request_error"`

      The broad category of the error.

      default: invalid_request_error

    - `message: string`

      A human-readable explanation of the error. Its wording can change, so don't match on it.

      default: Invalid request

  - `BetaAuthenticationErrorObject object`

    - `type: "authentication_error"`

      The broad category of the error.

      default: authentication_error

    - `message: string`

      A human-readable explanation of the error. Its wording can change, so don't match on it.

      default: Authentication error

  - `BetaBillingErrorObject object`

    - `type: "billing_error"`

      The broad category of the error.

      default: billing_error

    - `message: string`

      A human-readable explanation of the error. Its wording can change, so don't match on it.

      default: Billing error

  - `BetaPermissionErrorObject object`

    - `type: "permission_error"`

      The broad category of the error.

      default: permission_error

    - `message: string`

      A human-readable explanation of the error. Its wording can change, so don't match on it.

      default: Permission denied

  - `BetaNotFoundErrorObject object`

    - `type: "not_found_error"`

      The broad category of the error.

      default: not_found_error

    - `message: string`

      A human-readable explanation of the error. Its wording can change, so don't match on it.

      default: Not found

  - `BetaRateLimitErrorObject object`

    - `type: "rate_limit_error"`

      The broad category of the error.

      default: rate_limit_error

    - `message: string`

      A human-readable explanation of the error. Its wording can change, so don't match on it.

      default: Rate limited

  - `BetaGatewayTimeoutErrorObject object`

    - `type: "timeout_error"`

      The broad category of the error.

      default: timeout_error

    - `message: string`

      A human-readable explanation of the error. Its wording can change, so don't match on it.

      default: Request timeout

  - `BetaAPIErrorObject object`

    - `type: "api_error"`

      The broad category of the error.

      default: api_error

    - `message: string`

      A human-readable explanation of the error. Its wording can change, so don't match on it.

      default: Internal server error

  - `BetaOverloadedErrorObject object`

    - `type: "overloaded_error"`

      The broad category of the error.

      default: overloaded_error

    - `message: string`

      A human-readable explanation of the error. Its wording can change, so don't match on it.

      default: Overloaded

  - `BetaTargetStoreHeldErrorObject object`

    Returned with status 409 when a request to create a dream sets `output_behavior` to `update_existing` and another dream that writes into the same memory store hasn't fully stopped.

    The other dream is `pending` or `running`, or it has just stopped and is still finishing its last writes. `message` gives the ID of the other dream when the server can identify it. If that dream has already reached `completed`, `failed`, or `canceled`, retry after a short wait. Otherwise, either cancel the other dream or wait for it to end, then retry. The response sets the `x-should-retry` header to `false`.

    - `type: "conflict_error"`

    - `message: optional string`

### Beta Output Behavior

- `BetaOutputBehavior = BetaOutputBehaviorCreateNew or BetaOutputBehaviorUpdateExisting`

  Which memory store a dream writes its result to. Defaults to `create_new` when left out of a create request.

  - `BetaOutputBehaviorCreateNew object`

    Write the result to a new memory store that starts as a copy of the input memory store. This is the default.

    The new memory store is in the same workspace as the dream. The dream doesn't change the input memory store.

    - `type: "create_new"`

  - `BetaOutputBehaviorUpdateExisting object`

    Write the result into the input memory store instead of a new memory store.

    The credential must be allowed to write memory stores, or the request returns a 403 error. If another `update_existing` dream on the same memory store hasn't fully stopped, the request returns a 409 error.

    - `type: "update_existing"`

    - `memory_store_id: string`

      The ID of the memory store for the dream to write its result to (`memstore_...`). It must match the `memory_store_id` in the `memory_store` entry of `inputs`.

      minLength: 1
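
The two variants differ in shape: only `update_existing` carries a `memory_store_id`. A minimal sketch of producing either value follows, where `output_behavior_json` is a hypothetical helper and `memstore_example` is a placeholder ID.

```bash
# Hypothetical helper: print output_behavior as JSON.
#   $1 = create_new or update_existing
#   $2 = the memory store ID used in inputs (needed for update_existing)
# Assumption: the ID needs no JSON escaping.
output_behavior_json() {
  case $1 in
    create_new)
      echo '{"type":"create_new"}' ;;
    update_existing)
      [ -n "${2:-}" ] || return 1  # the ID must be at least one character
      printf '{"type":"update_existing","memory_store_id":"%s"}\n' "$2" ;;
    *)
      return 1 ;;
  esac
}

output_behavior_json create_new
output_behavior_json update_existing memstore_example
```

Passing the same shell variable to `inputs` and to this helper keeps the two memory store IDs identical.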

### Beta Output Behavior Create New

- `BetaOutputBehaviorCreateNew object`

  Write the result to a new memory store that starts as a copy of the input memory store. This is the default.

  The new memory store is in the same workspace as the dream. The dream doesn't change the input memory store.

  - `type: "create_new"`

### Beta Output Behavior Update Existing

- `BetaOutputBehaviorUpdateExisting object`

  Write the result into the input memory store instead of a new memory store.

  The credential must be allowed to write memory stores, or the request returns a 403 error. If another `update_existing` dream on the same memory store hasn't fully stopped, the request returns a 409 error.

  - `type: "update_existing"`

  - `memory_store_id: string`

    The ID of the memory store for the dream to write its result to (`memstore_...`). It must match the `memory_store_id` in the `memory_store` entry of `inputs`.

    minLength: 1

### Beta Target Store Held Error Object

- `BetaTargetStoreHeldErrorObject object`

  Returned with status 409 when a request to create a dream sets `output_behavior` to `update_existing` and another dream that writes into the same memory store hasn't fully stopped.

  The other dream is `pending` or `running`, or it has just stopped and is still finishing its last writes. `message` gives the ID of the other dream when the server can identify it. If that dream has already reached `completed`, `failed`, or `canceled`, retry after a short wait. Otherwise, either cancel the other dream or wait for it to end, then retry. The response sets the `x-should-retry` header to `false`.

  - `type: "conflict_error"`

  - `message: optional string`
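
What to do after this 409 depends on the status of the other dream. The sketch below encodes that decision, assuming the caller has already looked up that status. The name `next_step_after_conflict` and its labels are hypothetical, and the fallback for an unidentified dream is an assumption.

```bash
# Hypothetical helper: choose the next step after a conflict_error.
#   $1 = status of the other dream, or an empty string if it is unknown
next_step_after_conflict() {
  case ${1:-} in
    completed|failed|canceled)
      echo retry_shortly ;;    # it is only finishing its last writes
    pending|running)
      echo wait_or_cancel ;;   # retry once it has ended
    *)
      echo find_other_dream ;; # assumed fallback: message gave no usable ID
  esac
}

next_step_after_conflict canceled  # prints "retry_shortly"
next_step_after_conflict running   # prints "wait_or_cancel"
```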