---
title: Effective
url: https://platform.claude.com/docs/en/api/beta/organization/spend_limits/effective
---

# Effective

## List Effective Spend Limits

**GET** `/v1/organizations/spend_limits/effective`

List each member's effective spend limit and period-to-date spend.

Returns one row for each (member, period) pair that resolves to a spend
limit, along with the `source` scope the limit comes from (the member's own
per-user limit or an inherited one).
Results are paginated by member, so a member's periods never split across pages.
Supported for Claude Enterprise organizations only, not for Claude Console
organizations.
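
Reading every member means following the `next_page` cursor from one response into the `page` parameter of the next request. A minimal sketch, assuming a `null` `next_page` marks the last page and that cursors contain no escaped quotes; `fetch_page` and `list_all_pages` are hypothetical helper names, and the headers mirror this page's curl example.

```bash
BASE_URL="https://api.anthropic.com/v1/organizations/spend_limits/effective"

# Hypothetical helper: fetch one page. $1 is the cursor (empty for the first page).
fetch_page() {
  # Send the `page` parameter only when there is a cursor to send.
  if [ -n "$1" ]; then set -- --data-urlencode "page=$1"; else set --; fi
  curl -sS --fail -G "$BASE_URL" \
      -H 'anthropic-version: 2026-10-21' \
      -H "Authorization: Bearer $ANTHROPIC_API_KEY" \
      --data-urlencode "limit=100" "$@"
}

# Hypothetical helper: print every response body, following cursors.
list_all_pages() {
  local cursor="" body
  while :; do
    body=$(fetch_page "$cursor") || return 1
    printf '%s\n' "$body"
    # Extract a quoted next_page value; a null value yields an empty string.
    cursor=$(printf '%s\n' "$body" |
      sed -n 's/.*"next_page"[[:space:]]*:[[:space:]]*"\([^"]*\)".*/\1/p')
    # Assumption: no cursor means this was the last page.
    [ -n "$cursor" ] || break
  done
}

# Usage (requires network access and an API key):
#   list_all_pages > spend_limits.json
```

The cursor is opaque, so the sketch URL-encodes it and passes it back unchanged rather than parsing it.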

### Query parameters

- `limit: optional number`

  Maximum number of members per page. The limit counts members, not rows: a member's period rows never split across pages, so a page may contain more rows than `limit`. Defaults to `20`.

  default: 20, minimum: 1, maximum: 1000

- `page: optional string`

  Opaque cursor from a previous response's `next_page` field.

- `"period[]": optional array of BetaSpendLimitPeriod`

  Restrict the report to these limit periods. Omit to return a row for every period in which a member has a resolved spend limit.

  maxItems: 3

  - `"daily"`

  - `"monthly"`

  - `"weekly"`

- `"user_ids[]": optional array of string`

  Restrict the report to these members, by tagged user ID (`user_...`). At most 100 entries.

  maxItems: 100
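
The array filters can be combined in a single request. A minimal sketch, assuming each array value is sent by repeating its key (`period[]=daily&period[]=monthly`) and that the values are already URL-safe; `build_effective_url` is a hypothetical helper name.

```bash
# Hypothetical helper: print a filtered request URL.
# $1 = limit, $2 = space-separated periods, $3 = space-separated user IDs.
build_effective_url() {
  local url value
  url="https://api.anthropic.com/v1/organizations/spend_limits/effective?limit=$1"
  # Assumption: arrays are sent as repeated keys. %5B%5D is the encoded "[]".
  # $2 and $3 are left unquoted on purpose so they split on spaces.
  for value in $2; do url="$url&period%5B%5D=$value"; done
  for value in $3; do url="$url&user_ids%5B%5D=$value"; done
  printf '%s\n' "$url"
}

build_effective_url 50 "daily monthly" "user_01WxYzAbCdEfGhJkMnPqRsTu"
```

Percent-encoding the brackets keeps curl from treating `[]` as URL globbing syntax, so the printed URL can be passed to curl as-is.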

### Headers

- `"anthropic-version": optional string`

  The version of the Claude API you want to use.

  For details, see [versioning and version history](https://platform.claude.com/docs/en/api/versioning?sdk=http).

### Returns

- `data: array of BetaSpendSummary`

  - `actor: BetaSpendLimitUserActor or BetaSpendLimitScopedAPIKeyActor`

    - `BetaSpendLimitUserActor object`

      A user within the organization. `name` and `email_address` are
      null when the underlying account is unavailable or has been deleted;
      `deleted` is true only for deleted accounts.

      - `type: "user_actor"`

        Actor type. Always `user_actor`.

        default: user_actor

      - `deleted: boolean`

        True only when the underlying account has been deleted.

        default: false

      - `email_address: string or null`

        The user's email address. Null when the account is unavailable or has been deleted.

      - `name: string or null`

        The user's current display name. Null when the account is unavailable, has been deleted, or has no name set.

      - `user_id: string`

        Tagged ID of the user.

    - `BetaSpendLimitScopedAPIKeyActor object`

      A scoped Admin API key acting on behalf of the organization.

      - `type: "scoped_api_key_actor"`

        default: scoped_api_key_actor

      - `scoped_api_key_id: string`

  - `amount: string or null`

    Effective limit amount as a non-negative integer decimal string in the minor unit of `currency` (cents for USD). `null` means no limit applies for this row's `period`. Each period resolves independently, so another period may still cap this member.

  - `auto_raise: BetaSpendLimitAutoRaise or null`

    The `auto_raise` of the limit that `spend_limit_id` identifies: `null` unless `source` is the member's own per-user limit (type `user`) and that limit has an automatic raise.

    - `expires_at: string`

      RFC 3339 datetime at which the raise expires: the start of the limit's next period. The limit keeps the raised amount until Anthropic reverts it some time after that, so this timestamp can be in the past.

      format: date-time

    - `reverts_to: BetaSpendLimitAutoRaiseRevertsTo`

      What the revert does: restore the member's earlier per-user amount, or remove this limit so an inherited one applies again.

      - `BetaSpendLimitAutoRaiseRevertsToAmount object`

        The member had a per-user limit before the raise. The revert restores
        this amount.

        - `type: "amount"`

          Always `amount` for this variant.

          default: amount

        - `amount: string`

          The per-user limit the member had before the raise, as a non-negative integer decimal string in the minor unit of the limit's `currency`.

      - `BetaSpendLimitAutoRaiseRevertsToInherited object`

        The member had no per-user limit for this period before the raise. The
        revert removes this limit, and any inherited limit applies again.

        - `type: "inherited"`

          Always `inherited` for this variant.

          default: inherited

    - `spend_limit_increase_request_id: string`

      Tagged ID (`slir_...`) of the spend-limit increase request whose automatic approval set this limit.

  - `currency: string`

    ISO 4217 code of the organization's billing currency; the unit for `amount` and `period_to_date_spend`.

  - `period: BetaSpendLimitPeriod`

    Period this row's effective limit and spend are reported for.

    - `"daily"`

    - `"monthly"`

    - `"weekly"`

  - `period_to_date_spend: string`

    The member's spend so far in the current period, as a non-negative decimal string in the minor unit of `currency` (cents for USD). Metered usage is not rounded to whole cents, so the value may carry fractional minor units up to three decimal places (e.g. `"12050.5"`). Reads as `"0"` when the spend reading is temporarily unavailable.

  - `scope: BetaSpendLimitUserScope or BetaSpendLimitSeatTierScope or BetaSpendLimitRBACGroupScope or 4 more`

    - `BetaSpendLimitUserScope object`

      Scope selecting a single member of the organization.

      - `type: "user"`

        Scope type. Always `user` for this scope.

        default: user

      - `user_id: string`

        Tagged ID of the member the spend limit applies to.

    - `BetaSpendLimitSeatTierScope object`

      - `type: "seat_tier"`

        default: seat_tier

      - `seat_tier: string`

    - `BetaSpendLimitRBACGroupScope object`

      - `type: "rbac_group"`

        default: rbac_group

      - `rbac_group_id: string`

    - `BetaSpendLimitOrganizationServiceScope object`

      - `type: "organization_service"`

        default: organization_service

      - `service: string`

    - `BetaSpendLimitOrganizationScope object`

      - `type: "organization"`

        default: organization

    - `BetaSpendLimitWorkspaceScope object`

      Scope selecting one workspace of a Claude Console organization.

      - `type: "workspace"`

        Scope type. Always `workspace` for this scope.

        default: workspace

      - `workspace_id: string`

        Tagged ID of the workspace the spend limit applies to.

    - `BetaSpendLimitUsageTierScope object`

      Scope of the monthly spend cap Anthropic sets for a Claude Console
      organization from its usage tier, or a higher cap Anthropic granted the
      organization. Read-only; its `created_at` and `updated_at` are the
      organization's creation time, so `amount` can change while `updated_at` stays
      the same.

      - `type: "usage_tier"`

        Scope type. Always `usage_tier` for this scope.

        default: usage_tier

  - `source: BetaSpendLimitUserScope or BetaSpendLimitSeatTierScope or BetaSpendLimitRBACGroupScope or 4 more`

    Scope this row's spend limit comes from. Type `user` indicates the member's own per-user limit.

    - `BetaSpendLimitUserScope object`

      Scope selecting a single member of the organization.

    - `BetaSpendLimitSeatTierScope object`

    - `BetaSpendLimitRBACGroupScope object`

    - `BetaSpendLimitOrganizationServiceScope object`

    - `BetaSpendLimitOrganizationScope object`

    - `BetaSpendLimitWorkspaceScope object`

      Scope selecting one workspace of a Claude Console organization.

    - `BetaSpendLimitUsageTierScope object`

      Scope of the monthly spend cap Anthropic sets for a Claude Console
      organization from its usage tier, or a higher cap Anthropic granted the
      organization. Read-only; its `created_at` and `updated_at` are the
      organization's creation time, so `amount` can change while `updated_at` stays
      the same.

  - `spend_limit_id: string`

- `next_page: string or null`

  Opaque cursor to pass as the `page` query parameter to fetch the next page.
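
Because `amount` is an integer string and `period_to_date_spend` may carry up to three decimals, the remaining headroom for a row can be computed exactly by scaling both to thousandths of a minor unit. A minimal sketch, assuming the two fields have already been extracted as plain strings (with `null` passed literally) and have no leading zeros; `to_milli` and `remaining_spend` are hypothetical helper names.

```bash
# Hypothetical helper: convert a decimal string in minor units to an integer
# count of thousandths, avoiding floating-point rounding.
to_milli() {
  local whole frac
  case "$1" in
    *.*) whole="${1%%.*}"; frac="${1#*.}" ;;
    *)   whole="$1";       frac="" ;;
  esac
  # Right-pad the fraction to exactly three digits.
  frac=$(printf '%.3s' "${frac}000")
  # Prefixing 1 stops a fraction such as 050 from being read as octal.
  echo $(( whole * 1000 + 1$frac - 1000 ))
}

# Hypothetical helper: $1 = amount (or null), $2 = period_to_date_spend.
remaining_spend() {
  local left
  if [ "$1" = "null" ]; then
    echo "no limit for this period"
    return 0
  fi
  left=$(( $(to_milli "$1") - $(to_milli "$2") ))
  # Assumption: report zero headroom if spend is at or above the limit.
  if [ "$left" -lt 0 ]; then left=0; fi
  printf '%d.%03d\n' $(( left / 1000 )) $(( left % 1000 ))
}

remaining_spend 50000 12050.5   # prints 37949.500
```

The result is in minor units (cents for USD). A spend of `"0"` may mean the reading is temporarily unavailable, in which case the headroom is overstated.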

### Errors

Any method can also return the general [HTTP errors](https://platform.claude.com/docs/en/api/errors?sdk=http).

Each code below is the value of `error.details.error_code` in the response body.

- `organization_type_not_supported` (HTTP status 400)

  The endpoint does not support the organization's type. This endpoint supports Claude Enterprise organizations only.
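
A client can branch on the HTTP status together with `error.details.error_code`. A minimal sketch, assuming the `error_code` key appears at most once in the body; `explain_error` is a hypothetical helper name, and the sample body shows only the documented path, not a complete error response.

```bash
# Hypothetical helper: $1 = HTTP status, $2 = response body.
explain_error() {
  local code
  # Assumption: error_code occurs at most once, so a text match is enough.
  code=$(printf '%s\n' "$2" |
    sed -n 's/.*"error_code"[[:space:]]*:[[:space:]]*"\([^"]*\)".*/\1/p')
  case "$1:$code" in
    2??:*) echo "ok" ;;
    400:organization_type_not_supported) echo "unsupported organization type" ;;
    *) echo "unhandled error (HTTP $1)" ;;
  esac
}

# Illustrative body containing only the documented field path.
body='{"error": {"details": {"error_code": "organization_type_not_supported"}}}'
explain_error 400 "$body"   # prints unsupported organization type
```

With curl, `-o body.json -w '%{http_code}'` captures the body and the status separately for such a helper.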

### Example

```bash
curl https://api.anthropic.com/v1/organizations/spend_limits/effective \
    -H 'anthropic-version: 2026-10-21' \
    -H "Authorization: Bearer $ANTHROPIC_API_KEY"
```

#### Response (200)

```json
{
  "data": [
    {
      "actor": {
        "deleted": true,
        "email_address": "email_address",
        "name": "name",
        "type": "user_actor",
        "user_id": "user_01WxYzAbCdEfGhJkMnPqRsTu"
      },
      "amount": "50000",
      "auto_raise": {
        "expires_at": "2019-12-27T18:11:19.117Z",
        "reverts_to": {
          "amount": "50000",
          "type": "amount"
        },
        "spend_limit_increase_request_id": "spend_limit_increase_request_id"
      },
      "currency": "USD",
      "period": "daily",
      "period_to_date_spend": "12050.5",
      "scope": {
        "type": "user",
        "user_id": "user_01WxYzAbCdEfGhJkMnPqRsTu"
      },
      "source": {
        "type": "user",
        "user_id": "user_01WxYzAbCdEfGhJkMnPqRsTu"
      },
      "spend_limit_id": "spend_limit_id"
    }
  ],
  "next_page": "next_page"
}
```
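
A response in this shape can be flattened to one line per row, covering both actor types, a `null` `amount`, and both `reverts_to` variants. A minimal sketch, assuming `jq` is installed; `summarize_limits` is a hypothetical helper name, and the column layout and placeholder labels are illustrative choices.

```bash
# Hypothetical helper: read a response body on stdin and print tab-separated
# columns: actor ID, period, amount, source type, pending revert.
# Assumption: jq is available on PATH.
summarize_limits() {
  jq -r '.data[]
    | [
        # User actors carry user_id; API key actors carry scoped_api_key_id.
        (.actor.user_id // .actor.scoped_api_key_id),
        .period,
        # A null amount means no limit for this period.
        (.amount // "none"),
        .source.type,
        # Describe what the revert of an automatic raise will do, if any.
        (if .auto_raise == null then "-"
         elif .auto_raise.reverts_to.type == "amount"
         then "reverts to " + .auto_raise.reverts_to.amount
         else "reverts to inherited" end)
      ]
    | @tsv'
}

# Usage, given a saved response body:
#   summarize_limits < response.json
```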