---
title: Eligibility Lists
url: https://platform.claude.com/docs/en/api/beta/user_profiles/eligibility_lists
---

# Eligibility Lists

## List Eligibility Lists

**GET** `/v1/user_profiles/eligibility_lists`

List the versions of the eligibility list named by `policy`, newest first. To check whether a newer version has replaced the one you hold, send `limit=1` and compare the returned `id` with yours. Only platforms that Anthropic has approved to use this endpoint can call it.
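
A minimal sketch of the `limit=1` check, assuming `ANTHROPIC_API_KEY` is set. The function name `list_status` and its output words are hypothetical, and the `sed` extraction assumes the response has the documented shape.

```bash
# Hypothetical helper: list_status POLICY HELD_ID
# Prints "none", "current", or "changed <newest id>"; returns 1 if the request fails.
list_status() {
  body=$(curl -sS --fail -G https://api.anthropic.com/v1/user_profiles/eligibility_lists \
      -H 'anthropic-version: 2026-10-21' \
      -H 'anthropic-beta: platform-efs-attestation-2026-11-05' \
      -H "Authorization: Bearer $ANTHROPIC_API_KEY" \
      --data-urlencode "policy=$1" \
      -d 'limit=1') || return 1

  # Assumption: with limit=1 the body holds at most one "id" prefixed elst_.
  newest=$(printf '%s\n' "$body" | sed -n 's/.*"id": *"\(elst_[^"]*\)".*/\1/p')

  if [ -z "$newest" ]; then
    echo 'none'             # no versions came back
  elif [ "$newest" = "$2" ]; then
    echo 'current'          # the version you hold is the newest
  else
    echo "changed $newest"  # a newer version exists
  fi
}
```

Call it as `list_status efs_edc_20261119 elst_011CZkZEw1jJdr7oATSiWoB2`. A real JSON parser such as `jq` is sturdier than `sed` if one is available.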

### Query parameters

- `policy: string`

  The policy attestation key that names the list. If the value does not name a list, the response contains no versions.

- `limit: optional number`

  The maximum number of versions to return, from 1 to 1000. Defaults to 20.

  format: int32, maximum: 1000

- `page: optional string`

  The cursor for the page to return, taken from `next_page` in a previous response.

  Leave it out to get the first page.

### Headers

- `"anthropic-version": optional string`

  The version of the Claude API you want to use.

  Read more about [versioning and our version history](https://platform.claude.com/docs/en/api/versioning?sdk=http).

- `"anthropic-beta": optional array of AnthropicBeta`

  This endpoint is in beta, so although the header is marked optional, requests must include `platform-efs-attestation-2026-11-05` in it.

  - `string`

  - `"computer-use-2024-10-22"`

  - `"computer-use-2025-01-24"`

  - `"output-128k-2025-02-19"`

  - `"mcp-client-2025-04-04"`

  - `"mcp-client-2025-11-20"`

  - `"dev-full-thinking-2025-05-14"`

  - `"interleaved-thinking-2025-05-14"`

  - `"code-execution-2025-05-22"`

  - `"context-1m-2025-08-07"`

  - `"context-management-2025-06-27"`

  - `"model-context-window-exceeded-2025-08-26"`

  - `"fast-mode-2026-02-01"`

  - `"output-300k-2026-03-24"`

  - `"user-profiles-2026-03-24"`

  - `"user-profiles-2026-08-18"`

  - `"user-profiles-2026-09-04"`

  - `"advisor-tool-2026-03-01"`

  - `"managed-agents-2026-04-01"`

  - `"dreaming-2026-04-21"`

  - `"thinking-token-count-2026-05-13"`

  - `"server-side-fallback-2026-06-01"`

  - `"server-side-fallback-2026-07-01"`

  - `"fallback-credit-2026-06-01"`

  - `"fallback-credit-2026-07-01"`

  - `"agent-memory-2026-07-22"`

  - `"mid-conversation-tool-changes-2026-07-01"`

  - `"compact-2026-01-12"`

  - `"computer-use-2025-11-24"`

  - `"mcp-tunnels-2026-06-22"`

  - `"structured-outputs-2025-11-13"`

  - `"task-budgets-2026-03-13"`

  - `"thinking-display-updates-2026-08-18"`

  - `"mid-conversation-output-config-2026-07-01"`

  - `"thinking-binding-controls-2026-08-01"`

  - `"mid-conversation-system-clear-at-2026-08-21"`

  - `"compact-2026-09-04"`

  - `"inline-tools-2026-09-15"`

  - `"mcp-client-2026-09-15"`

  - `"ce-plugins-2026-09-01"`

  - `"spend-limit-reads-2026-09-26"`

  - `"telemetry-destinations-2026-08-11"`

  - `"webhooks-2026-10-07"`

  - `"admin-user-sign-out-2026-10-08"`

  - `"message-threads-2026-08-12"`

  - `"analytics-usage-cost-2026-08-24"`

  - `"experimental-claude-tag-2026-10-21"`

  - `"admin-ip-allowlist-2026-10-22"`

  - `"ce-claude-code-managed-settings-2026-10-06"`

  - `"ce-connectors-2026-09-16"`

  - `"ce-project-tags-2026-10-09"`

  - `"efs-2026-10-01"`

  - `"google-managed-data-controls-2026-09-01"`

  - `"mcp-client-2026-11-21"`

  - `"platform-efs-attestation-2026-11-05"`

  - `"resumption-2026-10-08"`

  - `"thinking-display-titles-2026-12-01"`

  - `"user-profiles-billing-2026-10-01"`

- `"anthropic-workspace-id": optional string`

  Optional header to select the Workspace for this request. The value is a Workspace ID (for example, `wrkspc_011CZkZaBF1tNoB5wlCeusgy`).

  Only needed for credentials that can act on more than one Workspace. A credential that belongs to a specific Workspace may omit it; if sent, it must match that Workspace.
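
One way to send the Workspace header only when it applies is sketched here. The function `claude_get` and the variable `WORKSPACE_ID` are hypothetical names; the header names and values are the ones this page uses.

```bash
# Hypothetical helper: claude_get PATH
# Adds anthropic-workspace-id only when WORKSPACE_ID (assumed name) is non-empty.
claude_get() {
  curl -sS --fail "https://api.anthropic.com$1" \
      -H 'anthropic-version: 2026-10-21' \
      -H 'anthropic-beta: platform-efs-attestation-2026-11-05' \
      -H "Authorization: Bearer $ANTHROPIC_API_KEY" \
      ${WORKSPACE_ID:+-H "anthropic-workspace-id: $WORKSPACE_ID"}
}
```

The `${VAR:+...}` expansion produces no arguments when the variable is unset or empty, so a credential tied to one Workspace can leave `WORKSPACE_ID` blank.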

### Returns

- `data: array of BetaEligibilityList`

  Versions on this page.

  - `type: "eligibility_list"`

    Object type. Always `eligibility_list`.

  - `id: string`

    Unique identifier for this version, prefixed `elst_`. Each version of a list has its own ID.

  - `created_at: string`

    When Anthropic published this version, in RFC 3339 format.

    format: date-time

  - `file: BetaEligibilityListFile`

    The length and hash of this version's file, for checking a downloaded copy.

    - `sha256: string`

      The SHA-256 of the file's bytes, as 64 lowercase hexadecimal characters.

    - `size_bytes: number`

      The file's length in bytes.

      format: int32

  - `policy: string`

    The policy attestation key that names this version's list.

- `next_page: string or null`

  Cursor for the next page, or `null` when there are no more results.
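
Paging through every version can be sketched by passing each `next_page` value back as `page` until it is `null`. The function name `list_all_versions` is hypothetical, and the text-based JSON extraction assumes the documented response shape.

```bash
# Hypothetical helper: list_all_versions POLICY
# Prints one version id per line, in the order the API returns them (newest first).
list_all_versions() {
  page=''
  while :; do
    # The first request omits "page"; later ones send the previous cursor.
    body=$(curl -sS --fail -G https://api.anthropic.com/v1/user_profiles/eligibility_lists \
        -H 'anthropic-version: 2026-10-21' \
        -H 'anthropic-beta: platform-efs-attestation-2026-11-05' \
        -H "Authorization: Bearer $ANTHROPIC_API_KEY" \
        --data-urlencode "policy=$1" \
        -d 'limit=1000' \
        ${page:+--data-urlencode "page=$page"}) || return 1

    printf '%s\n' "$body" | grep -o '"id": *"elst_[^"]*"' | cut -d '"' -f 4

    # A null next_page is unquoted, so the pattern does not match and page is empty.
    page=$(printf '%s\n' "$body" | sed -n 's/.*"next_page": *"\([^"]*\)".*/\1/p')
    [ -n "$page" ] || return 0
  done
}
```

The cursor is treated as opaque and URL-encoded rather than parsed.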

### Errors

Each code below is the value of `error.details.error_code` in the response body.

Any method can also return the general [HTTP errors](https://platform.claude.com/docs/en/api/errors?sdk=http).

- `authorization_check_unavailable` (HTTP status 503)

  One of the organization's approvals from Anthropic is temporarily unreadable, so the request was not processed. Retry the request, waiting for the `Retry-After` delay first if the response includes one.
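
A minimal retry sketch for this error. The helper names, the five-attempt cap, and the exponential fallback delay are assumptions; it also assumes `Retry-After` holds a number of seconds, and it retries any 503 without inspecting the error code.

```bash
# Hypothetical helper: retry_delay HEADERS_FILE ATTEMPT
# Prints Retry-After in seconds, else an assumed fallback of 2^ATTEMPT.
retry_delay() {
  seconds=$(tr -d '\r' < "$1" | sed -n 's/^[Rr]etry-[Aa]fter: *\([0-9][0-9]*\)$/\1/p')
  fallback=$((1 << $2))
  echo "${seconds:-$fallback}"
}

# Hypothetical helper: get_with_retry URL OUTPUT_FILE
# Writes the body to OUTPUT_FILE and prints the final HTTP status.
get_with_retry() {
  headers=$(mktemp)
  for attempt in 1 2 3 4 5; do  # assumed cap of five attempts
    status=$(curl -sS -D "$headers" -o "$2" -w '%{http_code}' "$1" \
        -H 'anthropic-version: 2026-10-21' \
        -H 'anthropic-beta: platform-efs-attestation-2026-11-05' \
        -H "Authorization: Bearer $ANTHROPIC_API_KEY")
    # Stop on anything other than 503, or when attempts run out.
    if [ "$status" != 503 ] || [ "$attempt" -eq 5 ]; then
      break
    fi
    sleep "$(retry_delay "$headers" "$attempt")"
  done
  rm -f "$headers"
  echo "$status"
}
```

For one-off calls, curl's own `--retry` option also treats 503 as transient and, since curl 7.66.0, honors `Retry-After`.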

### Example

```bash
curl -G https://api.anthropic.com/v1/user_profiles/eligibility_lists \
    -H 'anthropic-version: 2026-10-21' \
    -H 'anthropic-beta: platform-efs-attestation-2026-11-05' \
    -H "Authorization: Bearer $ANTHROPIC_API_KEY" \
    -d 'policy=policy'
```

#### Response (200)

```json
{
  "data": [
    {
      "id": "elst_011CZkZEw1jJdr7oATSiWoB2",
      "created_at": "2026-11-20T17:00:00Z",
      "file": {
        "sha256": "9f86d081884c7d659a2feaa0c55ad015a3bf4f1b2b0b822cd15d6c15b0f00a08",
        "size_bytes": 5641440
      },
      "policy": "efs_edc_20261119",
      "type": "eligibility_list"
    }
  ],
  "next_page": "next_page"
}
```

### Example (Claude Platform on AWS)

```bash
curl -G https://aws-external-anthropic.$AWS_REGION.api.aws/v1/user_profiles/eligibility_lists \
    -H 'anthropic-version: 2026-10-21' \
    -H 'anthropic-beta: platform-efs-attestation-2026-11-05' \
    --aws-sigv4 "aws:amz:$AWS_REGION:aws-external-anthropic" \
    --user "$AWS_ACCESS_KEY_ID:$AWS_SECRET_ACCESS_KEY" \
    -H "x-amz-security-token: $AWS_SESSION_TOKEN" \
    -H "anthropic-workspace-id: $ANTHROPIC_AWS_WORKSPACE_ID" \
    -d 'policy=policy'
```

### Example (Google Cloud, Anthropic managed)

```bash
curl -G https://claude.googleapis.com/v1/projects/$ANTHROPIC_GOOGLE_CLOUD_PROJECT/locations/global/claudeOrganization/invoke/v1/user_profiles/eligibility_lists \
    -H 'anthropic-version: 2026-10-21' \
    -H 'anthropic-beta: platform-efs-attestation-2026-11-05' \
    -H "Authorization: Bearer $(gcloud auth application-default print-access-token)" \
    -d 'policy=policy'
```

## Get Eligibility List

**GET** `/v1/user_profiles/eligibility_lists/{eligibility_list_id}`

Read one version of an eligibility list. Only platforms that Anthropic has approved to use this endpoint can call it.

### Path parameters

- `eligibility_list_id: string`

  The ID of the version to read (`elst_...`).

### Headers

- `"anthropic-version": optional string`

  The version of the Claude API you want to use.

  Read more about [versioning and our version history](https://platform.claude.com/docs/en/api/versioning?sdk=http).

- `"anthropic-beta": optional array of AnthropicBeta`

  This endpoint is in beta, so although the header is marked optional, requests must include `platform-efs-attestation-2026-11-05` in it.

  - `string`

  - `"computer-use-2024-10-22"`

  - `"computer-use-2025-01-24"`

  - `"output-128k-2025-02-19"`

  - `"mcp-client-2025-04-04"`

  - `"mcp-client-2025-11-20"`

  - `"dev-full-thinking-2025-05-14"`

  - `"interleaved-thinking-2025-05-14"`

  - `"code-execution-2025-05-22"`

  - `"context-1m-2025-08-07"`

  - `"context-management-2025-06-27"`

  - `"model-context-window-exceeded-2025-08-26"`

  - `"fast-mode-2026-02-01"`

  - `"output-300k-2026-03-24"`

  - `"user-profiles-2026-03-24"`

  - `"user-profiles-2026-08-18"`

  - `"user-profiles-2026-09-04"`

  - `"advisor-tool-2026-03-01"`

  - `"managed-agents-2026-04-01"`

  - `"dreaming-2026-04-21"`

  - `"thinking-token-count-2026-05-13"`

  - `"server-side-fallback-2026-06-01"`

  - `"server-side-fallback-2026-07-01"`

  - `"fallback-credit-2026-06-01"`

  - `"fallback-credit-2026-07-01"`

  - `"agent-memory-2026-07-22"`

  - `"mid-conversation-tool-changes-2026-07-01"`

  - `"compact-2026-01-12"`

  - `"computer-use-2025-11-24"`

  - `"mcp-tunnels-2026-06-22"`

  - `"structured-outputs-2025-11-13"`

  - `"task-budgets-2026-03-13"`

  - `"thinking-display-updates-2026-08-18"`

  - `"mid-conversation-output-config-2026-07-01"`

  - `"thinking-binding-controls-2026-08-01"`

  - `"mid-conversation-system-clear-at-2026-08-21"`

  - `"compact-2026-09-04"`

  - `"inline-tools-2026-09-15"`

  - `"mcp-client-2026-09-15"`

  - `"ce-plugins-2026-09-01"`

  - `"spend-limit-reads-2026-09-26"`

  - `"telemetry-destinations-2026-08-11"`

  - `"webhooks-2026-10-07"`

  - `"admin-user-sign-out-2026-10-08"`

  - `"message-threads-2026-08-12"`

  - `"analytics-usage-cost-2026-08-24"`

  - `"experimental-claude-tag-2026-10-21"`

  - `"admin-ip-allowlist-2026-10-22"`

  - `"ce-claude-code-managed-settings-2026-10-06"`

  - `"ce-connectors-2026-09-16"`

  - `"ce-project-tags-2026-10-09"`

  - `"efs-2026-10-01"`

  - `"google-managed-data-controls-2026-09-01"`

  - `"mcp-client-2026-11-21"`

  - `"platform-efs-attestation-2026-11-05"`

  - `"resumption-2026-10-08"`

  - `"thinking-display-titles-2026-12-01"`

  - `"user-profiles-billing-2026-10-01"`

- `"anthropic-workspace-id": optional string`

  Optional header to select the Workspace for this request. The value is a Workspace ID (for example, `wrkspc_011CZkZaBF1tNoB5wlCeusgy`).

  Only needed for credentials that can act on more than one Workspace. A credential that belongs to a specific Workspace may omit it; if sent, it must match that Workspace.

### Returns

- `BetaEligibilityList object`

  One version of an eligibility list: the organizations that Anthropic has determined meet the definition in one of its policies. Each version is a complete list in a single file and never changes.

  - `type: "eligibility_list"`

    Object type. Always `eligibility_list`.

  - `id: string`

    Unique identifier for this version, prefixed `elst_`. Each version of a list has its own ID.

  - `created_at: string`

    When Anthropic published this version, in RFC 3339 format.

    format: date-time

  - `file: BetaEligibilityListFile`

    The length and hash of this version's file, for checking a downloaded copy.

    - `sha256: string`

      The SHA-256 of the file's bytes, as 64 lowercase hexadecimal characters.

    - `size_bytes: number`

      The file's length in bytes.

      format: int32

  - `policy: string`

    The policy attestation key that names this version's list.
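
The two `file` fields are what a downloaded copy is checked against. A sketch of reading them, with the hypothetical name `file_fingerprint` and a `sed` extraction that assumes the documented response shape:

```bash
# Hypothetical helper: file_fingerprint ELIGIBILITY_LIST_ID
# Prints "<size_bytes> <sha256>"; returns 1 if the request fails or a field is missing.
file_fingerprint() {
  body=$(curl -sS --fail "https://api.anthropic.com/v1/user_profiles/eligibility_lists/$1" \
      -H 'anthropic-version: 2026-10-21' \
      -H 'anthropic-beta: platform-efs-attestation-2026-11-05' \
      -H "Authorization: Bearer $ANTHROPIC_API_KEY") || return 1

  size=$(printf '%s\n' "$body" | sed -n 's/.*"size_bytes": *\([0-9][0-9]*\).*/\1/p')
  # Accept only 64 lowercase hexadecimal characters, as documented.
  sha=$(printf '%s\n' "$body" | sed -n 's/.*"sha256": *"\([0-9a-f]\{64\}\)".*/\1/p')

  if [ -z "$size" ] || [ -z "$sha" ]; then
    return 1
  fi
  echo "$size $sha"
}
```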

### Errors

Each code below is the value of `error.details.error_code` in the response body.

Any method can also return the general [HTTP errors](https://platform.claude.com/docs/en/api/errors?sdk=http).

- `eligibility_list_not_found` (HTTP status 404)

  This ID does not match any eligibility list version that the organization can read.

- `authorization_check_unavailable` (HTTP status 503)

  One of the organization's approvals from Anthropic is temporarily unreadable, so the request was not processed. Retry the request, waiting for the `Retry-After` delay first if the response includes one.

### Example

```bash
curl "https://api.anthropic.com/v1/user_profiles/eligibility_lists/$ELIGIBILITY_LIST_ID" \
    -H 'anthropic-version: 2026-10-21' \
    -H 'anthropic-beta: platform-efs-attestation-2026-11-05' \
    -H "Authorization: Bearer $ANTHROPIC_API_KEY"
```

#### Response (200)

```json
{
  "id": "elst_011CZkZEw1jJdr7oATSiWoB2",
  "created_at": "2026-11-20T17:00:00Z",
  "file": {
    "sha256": "9f86d081884c7d659a2feaa0c55ad015a3bf4f1b2b0b822cd15d6c15b0f00a08",
    "size_bytes": 5641440
  },
  "policy": "efs_edc_20261119",
  "type": "eligibility_list"
}
```

### Example (Claude Platform on AWS)

```bash
curl "https://aws-external-anthropic.$AWS_REGION.api.aws/v1/user_profiles/eligibility_lists/$ELIGIBILITY_LIST_ID" \
    -H 'anthropic-version: 2026-10-21' \
    -H 'anthropic-beta: platform-efs-attestation-2026-11-05' \
    --aws-sigv4 "aws:amz:$AWS_REGION:aws-external-anthropic" \
    --user "$AWS_ACCESS_KEY_ID:$AWS_SECRET_ACCESS_KEY" \
    -H "x-amz-security-token: $AWS_SESSION_TOKEN" \
    -H "anthropic-workspace-id: $ANTHROPIC_AWS_WORKSPACE_ID"
```

### Example (Google Cloud, Anthropic managed)

```bash
curl "https://claude.googleapis.com/v1/projects/$ANTHROPIC_GOOGLE_CLOUD_PROJECT/locations/global/claudeOrganization/invoke/v1/user_profiles/eligibility_lists/$ELIGIBILITY_LIST_ID" \
    -H 'anthropic-version: 2026-10-21' \
    -H 'anthropic-beta: platform-efs-attestation-2026-11-05' \
    -H "Authorization: Bearer $(gcloud auth application-default print-access-token)"
```

## Download Eligibility List

**GET** `/v1/user_profiles/eligibility_lists/{eligibility_list_id}/content`

Download the file for one version of an eligibility list. Compare the downloaded copy's length and SHA-256 with the version's `file.size_bytes` and `file.sha256`, and download it again if either differs. Only platforms that Anthropic has approved to use this endpoint can call it.
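
A minimal sketch of the download-and-compare loop, assuming `sha256sum` from GNU coreutils (on macOS, `shasum -a 256` is the usual substitute). The helper names and the three-attempt cap are assumptions.

```bash
# Hypothetical helper: matches_version FILE SIZE_BYTES SHA256
# Succeeds only when both the length and the hash match.
matches_version() {
  [ "$(wc -c < "$1" | tr -d ' ')" = "$2" ] &&
    [ "$(sha256sum < "$1" | cut -d ' ' -f 1)" = "$3" ]
}

# Hypothetical helper: download_verified ID SIZE_BYTES SHA256 OUTPUT_FILE
download_verified() {
  for attempt in 1 2 3; do  # assumed cap of three attempts
    if curl -sS --fail -o "$4" \
        "https://api.anthropic.com/v1/user_profiles/eligibility_lists/$1/content" \
        -H 'anthropic-version: 2026-10-21' \
        -H 'anthropic-beta: platform-efs-attestation-2026-11-05' \
        -H "Authorization: Bearer $ANTHROPIC_API_KEY" &&
        matches_version "$4" "$2" "$3"; then
      return 0
    fi
    echo "attempt $attempt failed or did not match" >&2
  done
  rm -f "$4"  # do not keep a copy that failed the check
  return 1
}
```

Checking the length first is cheap and catches a truncated transfer before any hashing.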

### Path parameters

- `eligibility_list_id: string`

  The ID of the version whose file to download (`elst_...`).

### Headers

- `"anthropic-version": optional string`

  The version of the Claude API you want to use.

  Read more about [versioning and our version history](https://platform.claude.com/docs/en/api/versioning?sdk=http).

- `"anthropic-beta": optional array of AnthropicBeta`

  This endpoint is in beta, so although the header is marked optional, requests must include `platform-efs-attestation-2026-11-05` in it.

  - `string`

  - `"computer-use-2024-10-22"`

  - `"computer-use-2025-01-24"`

  - `"output-128k-2025-02-19"`

  - `"mcp-client-2025-04-04"`

  - `"mcp-client-2025-11-20"`

  - `"dev-full-thinking-2025-05-14"`

  - `"interleaved-thinking-2025-05-14"`

  - `"code-execution-2025-05-22"`

  - `"context-1m-2025-08-07"`

  - `"context-management-2025-06-27"`

  - `"model-context-window-exceeded-2025-08-26"`

  - `"fast-mode-2026-02-01"`

  - `"output-300k-2026-03-24"`

  - `"user-profiles-2026-03-24"`

  - `"user-profiles-2026-08-18"`

  - `"user-profiles-2026-09-04"`

  - `"advisor-tool-2026-03-01"`

  - `"managed-agents-2026-04-01"`

  - `"dreaming-2026-04-21"`

  - `"thinking-token-count-2026-05-13"`

  - `"server-side-fallback-2026-06-01"`

  - `"server-side-fallback-2026-07-01"`

  - `"fallback-credit-2026-06-01"`

  - `"fallback-credit-2026-07-01"`

  - `"agent-memory-2026-07-22"`

  - `"mid-conversation-tool-changes-2026-07-01"`

  - `"compact-2026-01-12"`

  - `"computer-use-2025-11-24"`

  - `"mcp-tunnels-2026-06-22"`

  - `"structured-outputs-2025-11-13"`

  - `"task-budgets-2026-03-13"`

  - `"thinking-display-updates-2026-08-18"`

  - `"mid-conversation-output-config-2026-07-01"`

  - `"thinking-binding-controls-2026-08-01"`

  - `"mid-conversation-system-clear-at-2026-08-21"`

  - `"compact-2026-09-04"`

  - `"inline-tools-2026-09-15"`

  - `"mcp-client-2026-09-15"`

  - `"ce-plugins-2026-09-01"`

  - `"spend-limit-reads-2026-09-26"`

  - `"telemetry-destinations-2026-08-11"`

  - `"webhooks-2026-10-07"`

  - `"admin-user-sign-out-2026-10-08"`

  - `"message-threads-2026-08-12"`

  - `"analytics-usage-cost-2026-08-24"`

  - `"experimental-claude-tag-2026-10-21"`

  - `"admin-ip-allowlist-2026-10-22"`

  - `"ce-claude-code-managed-settings-2026-10-06"`

  - `"ce-connectors-2026-09-16"`

  - `"ce-project-tags-2026-10-09"`

  - `"efs-2026-10-01"`

  - `"google-managed-data-controls-2026-09-01"`

  - `"mcp-client-2026-11-21"`

  - `"platform-efs-attestation-2026-11-05"`

  - `"resumption-2026-10-08"`

  - `"thinking-display-titles-2026-12-01"`

  - `"user-profiles-billing-2026-10-01"`

- `"anthropic-workspace-id": optional string`

  Optional header to select the Workspace for this request. The value is a Workspace ID (for example, `wrkspc_011CZkZaBF1tNoB5wlCeusgy`).

  Only needed for credentials that can act on more than one Workspace. A credential that belongs to a specific Workspace may omit it; if sent, it must match that Workspace.

### Errors

Each code below is the value of `error.details.error_code` in the response body.

Any method can also return the general [HTTP errors](https://platform.claude.com/docs/en/api/errors?sdk=http).

- `eligibility_list_file_retired` (HTTP status 404)

  The version's file has been retired. List the versions again and download the newest.

- `eligibility_list_not_found` (HTTP status 404)

  This ID does not match any eligibility list version that the organization can read.

- `authorization_check_unavailable` (HTTP status 503)

  One of the organization's approvals from Anthropic is temporarily unreadable, so the request was not processed. Retry the request, waiting for the `Retry-After` delay first if the response includes one.
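
Two of these errors share HTTP status 404, so the status alone cannot tell them apart. A sketch of branching on `error.details.error_code` instead; the function name and action words are hypothetical, and the sample body is trimmed to the one documented field.

```bash
# Hypothetical helper: next_action RESPONSE_BODY
# Maps the documented error codes to an illustrative action word.
next_action() {
  code=$(printf '%s\n' "$1" | sed -n 's/.*"error_code": *"\([^"]*\)".*/\1/p')
  case $code in
    eligibility_list_file_retired)   echo 'list-again' ;;  # download the newest version
    eligibility_list_not_found)      echo 'check-id' ;;    # no readable version has this ID
    authorization_check_unavailable) echo 'retry' ;;       # honor Retry-After if present
    *)                               echo 'other' ;;       # a general HTTP error
  esac
}

# Trimmed sample body, not a full API response.
next_action '{"error":{"details":{"error_code":"eligibility_list_file_retired"}}}'
# prints list-again
```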

### Example

```bash
curl https://api.anthropic.com/v1/user_profiles/eligibility_lists/$ELIGIBILITY_LIST_ID/content \
    -H 'anthropic-version: 2026-10-21' \
    -H 'anthropic-beta: platform-efs-attestation-2026-11-05' \
    -H "Authorization: Bearer $ANTHROPIC_API_KEY"
```

### Example (Claude Platform on AWS)

```bash
curl https://aws-external-anthropic.$AWS_REGION.api.aws/v1/user_profiles/eligibility_lists/$ELIGIBILITY_LIST_ID/content \
    -H 'anthropic-version: 2026-10-21' \
    -H 'anthropic-beta: platform-efs-attestation-2026-11-05' \
    --aws-sigv4 "aws:amz:$AWS_REGION:aws-external-anthropic" \
    --user "$AWS_ACCESS_KEY_ID:$AWS_SECRET_ACCESS_KEY" \
    -H "x-amz-security-token: $AWS_SESSION_TOKEN" \
    -H "anthropic-workspace-id: $ANTHROPIC_AWS_WORKSPACE_ID"
```

### Example (Google Cloud, Anthropic managed)

```bash
curl https://claude.googleapis.com/v1/projects/$ANTHROPIC_GOOGLE_CLOUD_PROJECT/locations/global/claudeOrganization/invoke/v1/user_profiles/eligibility_lists/$ELIGIBILITY_LIST_ID/content \
    -H 'anthropic-version: 2026-10-21' \
    -H 'anthropic-beta: platform-efs-attestation-2026-11-05' \
    -H "Authorization: Bearer $(gcloud auth application-default print-access-token)"
```

## Domain types

### Beta Eligibility List

- `BetaEligibilityList object`

  One version of an eligibility list: the organizations that Anthropic has determined meet the definition in one of its policies. Each version is a complete list in a single file and never changes.

  - `type: "eligibility_list"`

    Object type. Always `eligibility_list`.

  - `id: string`

    Unique identifier for this version, prefixed `elst_`. Each version of a list has its own ID.

  - `created_at: string`

    When Anthropic published this version, in RFC 3339 format.

    format: date-time

  - `file: BetaEligibilityListFile`

    The length and hash of this version's file, for checking a downloaded copy.

    - `sha256: string`

      The SHA-256 of the file's bytes, as 64 lowercase hexadecimal characters.

    - `size_bytes: number`

      The file's length in bytes.

      format: int32

  - `policy: string`

    The policy attestation key that names this version's list.
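
Because a version never changes, its `id` can serve as a cache key. A sketch under that reading, where `cached_list`, `CACHE_DIR`, and the `.part` suffix are hypothetical and `sha256sum` is assumed to be available:

```bash
# Hypothetical helper: cached_list ID SHA256
# Prints the path of a verified local copy, downloading it only on a cache miss.
cached_list() {
  path="${CACHE_DIR:-.}/$1"  # CACHE_DIR is an assumed variable
  if [ ! -f "$path" ]; then
    if curl -sS --fail -o "$path.part" \
        "https://api.anthropic.com/v1/user_profiles/eligibility_lists/$1/content" \
        -H 'anthropic-version: 2026-10-21' \
        -H 'anthropic-beta: platform-efs-attestation-2026-11-05' \
        -H "Authorization: Bearer $ANTHROPIC_API_KEY" &&
        [ "$(sha256sum < "$path.part" | cut -d ' ' -f 1)" = "$2" ]; then
      mv "$path.part" "$path"  # publish only after the hash matches
    else
      rm -f "$path.part"
      return 1
    fi
  fi
  echo "$path"
}
```

Writing to a temporary name first keeps a partial download from being mistaken for a cached version.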

### Beta Eligibility List File

- `BetaEligibilityListFile object`

  The length and hash of a version's file, computed over the file itself rather than over a compressed transfer.

  - `sha256: string`

    The SHA-256 of the file's bytes, as 64 lowercase hexadecimal characters.

  - `size_bytes: number`

    The file's length in bytes.

    format: int32
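
An offline sketch of why the distinction matters, using a made-up four-byte file and gzip as a stand-in for whatever compression a transfer might use (this page does not say which, if any, is applied):

```bash
dir=$(mktemp -d)
printf 'test' > "$dir/list"           # stand-in for a version's file
gzip -c "$dir/list" > "$dir/list.gz"  # stand-in for a compressed transfer

plain=$(sha256sum < "$dir/list" | cut -d ' ' -f 1)
wire=$(sha256sum < "$dir/list.gz" | cut -d ' ' -f 1)
decoded=$(gzip -dc "$dir/list.gz" | sha256sum | cut -d ' ' -f 1)
rm -rf "$dir"

# Only the decompressed bytes hash to the same value as the file.
echo "file:       $plain"
echo "compressed: $wire"
echo "decoded:    $decoded"
```

If you request compression with curl's `--compressed` option, curl decompresses the body before saving it, so the saved copy is the one to compare.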

### Beta Eligibility List File Retired Error Details

- `BetaEligibilityListFileRetiredErrorDetails object`

  - `error_code: "eligibility_list_file_retired"`

### Beta Eligibility List Not Found Error Details

- `BetaEligibilityListNotFoundErrorDetails object`

  - `error_code: "eligibility_list_not_found"`

## Errors

### eligibility_list_file_retired

HTTP status 404

- `error_code: "eligibility_list_file_retired"`

  The version's file has been retired. List the versions again and download the newest.

  - `details: BetaEligibilityListFileRetiredErrorDetails`

    - `error_code: "eligibility_list_file_retired"`

### eligibility_list_not_found

HTTP status 404

- `error_code: "eligibility_list_not_found"`

  This ID does not match any eligibility list version that the organization can read.

  - `details: BetaEligibilityListNotFoundErrorDetails`

    - `error_code: "eligibility_list_not_found"`