---
title: Enable API Key
url: https://platform.claude.com/docs/en/api/beta/organization/api_keys/enable
---

# Enable API Key

**POST** `/v1/organizations/api_keys/{api_key_id}/enable`

Turn a disabled API key back on, which sets its `status` to `active`.

An archived or expired API key can't be turned back on. A disabled Admin API key
can be turned back on only in the Console.
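
These rules can be checked before sending a request. The following is a minimal sketch, assuming that a disabled key reports the `inactive` status (this page does not say so explicitly). The helper name `can_enable_via_api` is hypothetical; its arguments are the key's `status` and `key_type` values.

```bash
# Hypothetical helper: succeeds when this endpoint looks able to enable the key.
# Usage: can_enable_via_api STATUS KEY_TYPE
can_enable_via_api() {
  local key_status=$1 key_type=$2

  # Assumption: "disabled" corresponds to "inactive". This rejects archived and
  # expired keys, and skips keys that are already active.
  [ "$key_status" = inactive ] || return 1

  # Admin API keys ("legacy_admin") can be turned back on only in the Console.
  [ "$key_type" != legacy_admin ]
}

if can_enable_via_api inactive user; then
  echo "eligible"  # prints "eligible"
fi
```

A local check like this only avoids requests that are bound to fail. The request can still be refused, for example when an active key limit has been reached.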

## Path parameters

- `api_key_id: string`

  ID of the API key.

## Headers

- `"anthropic-version": optional string`

  The version of the Claude API you want to use.

  Read more about [versioning and our version history](https://platform.claude.com/docs/en/api/versioning?sdk=http).

## Returns

- `BetaAPIKey object`

  - `type: "api_key"`

    Object type.

    For API keys, this is always `"api_key"`.

    default: api_key

  - `id: string`

    ID of the API key.

  - `created_at: string`

    RFC 3339 datetime string indicating when the API key was created.

    format: date-time

  - `created_by: BetaAPIKeyCreatedBy or null`

    The ID and type of the actor that created the API key, or `null` when the
    creator is not recorded (legacy, workload-identity-federated, or
    system-created keys).

    - `type: "service_account" or "user"`

      Type of the actor that created the object.

      - `"service_account"`

      - `"user"`

    - `id: string`

      ID of the actor that created the object.

  - `expires_at: string or null`

    RFC 3339 datetime string indicating when the API key expires, or `null` if it never expires.

    format: date-time

  - `key_type: BetaAPIKeyType`

    Type of the API key.

    - `"user"` or `"service_account"`: acts as the user or service account in `principal`.
    - `"legacy_workspace"`: has a Workspace and no `principal`.
    - `"legacy_admin"`: an Admin API key, which has no Workspace and no `principal`.

    `key_type` will never need to carry additional data for any type, because `principal` identifies who the key acts as and `scope` identifies where it belongs.

    - `"legacy_admin"`

    - `"legacy_workspace"`

    - `"service_account"`

    - `"user"`

  - `name: string`

    Name of the API key.

  - `partial_key_hint: string or null`

    Partially redacted hint for the API key.

  - `principal: BetaAPIKeyUserActor or BetaAPIKeyServiceAccountActor or null`

    The principal the API key acts as (a User or a Service Account), or `null` if the API key is not bound to a principal.

    - `BetaAPIKeyUserActor object`

      - `type: "user_actor"`

        Principal type. Always `"user_actor"` for a User.

        default: user_actor

      - `user_id: string`

        ID of the User the API key acts as.

    - `BetaAPIKeyServiceAccountActor object`

      - `type: "service_account_actor"`

        Principal type. Always `"service_account_actor"` for a Service Account.

        default: service_account_actor

      - `service_account_id: string`

        ID of the Service Account the API key acts as.

  - `scope: BetaAPIKeyOrganizationScope or BetaAPIKeyWorkspaceScope`

    Where the API key belongs.

    If the key has a Workspace, this is `{"type": "workspace", "workspace_id": "wrkspc_..."}`, with the Workspace's real ID even when it is the organization's default Workspace. For an Admin API key or a principal-bound API key that has no Workspace, this is `{"type": "organization"}`.

    - `BetaAPIKeyOrganizationScope object`

      - `type: "organization"`

        Scope type. Always `"organization"`: the API key has no Workspace. Only a principal-bound API key or an Admin API key can have this scope.

        default: organization

    - `BetaAPIKeyWorkspaceScope object`

      - `type: "workspace"`

        Scope type. Always `"workspace"`: the API key belongs to one Workspace.

        default: workspace

      - `workspace_id: string`

        ID of the Workspace the API key belongs to, including when it is the organization's default Workspace.

  - `status: "active" or "archived" or "expired" or "inactive"`

    Status of the API key.

    - `"active"`

    - `"archived"`

    - `"expired"`

    - `"inactive"`
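
The fields `key_type`, `principal`, and `scope` together say who a key acts as and where it belongs. One way to summarize them is sketched here. The helpers `json_string` and `describe_key` are hypothetical, and the `sed` extraction assumes each requested field name appears once in the object and holds a string without escaped quotes. The sample object is trimmed to the fields the sketch reads.

```bash
# Hypothetical helper: print the string value of field $1 from the JSON text $2.
# Assumption: the field name is unique and its value has no escaped quotes.
json_string() {
  printf '%s\n' "$2" |
    sed -n "s/.*\"$1\"[[:space:]]*:[[:space:]]*\"\([^\"]*\)\".*/\1/p" |
    head -n 1
}

# Hypothetical helper: print the principal and scope of an API key object.
describe_key() {
  local json=$1 actor workspace

  # key_type tells us which principal field to read, if any.
  case $(json_string key_type "$json") in
    user) actor="user $(json_string user_id "$json")" ;;
    service_account) actor="service account $(json_string service_account_id "$json")" ;;
    legacy_workspace | legacy_admin) actor="no principal" ;;
    *) actor="unknown key type" ;;
  esac

  # Only a workspace scope has workspace_id; otherwise the scope is the organization.
  workspace=$(json_string workspace_id "$json")
  printf '%s, scope: %s\n' "$actor" "${workspace:-organization}"
}

describe_key '{"key_type": "legacy_admin", "principal": null, "scope": {"type": "organization"}}'
# prints "no principal, scope: organization"
```

A dedicated JSON parser such as `jq` is a safer choice than pattern matching for production scripts.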

## Errors

Each code below is the value of `error.details.error_code` in the response body.

Like any method, this one can also return the general [HTTP errors](https://platform.claude.com/docs/en/api/errors?sdk=http).

- `org_api_key_limit_exceeded` (HTTP status 400)

  The organization has reached its limit of active API keys.

- `workspace_api_key_limit_exceeded` (HTTP status 400)

  The Workspace has reached its limit of active API keys.

- `api_key_requester_unconfirmed` (HTTP status 403)

  The API could not confirm that this request came from your organization, so it refused a change to an API key.

  - If you were updating an API key, the key did not change.
  - If you were archiving a service account, it is archived, but some of its API keys are not.
  - If you were removing a user, they are still a member, but they may be signed out and some of their API keys may be turned off.

  It is safe to send the same request again. If the error continues, contact Anthropic support and give them the `request_id` from this response.

- `sandbox_egress_restricted` (HTTP status 403)

  The request came from a Claude sandbox with restricted network access, and such a sandbox is not allowed to make it. Send the request from outside the sandbox, or from a sandbox with unrestricted network access.
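
The error codes above call for different responses from the caller, which can be sketched as a lookup. The helper `next_step` and its output labels are hypothetical, the sample body is trimmed to `error.details.error_code`, and the idea that reducing the number of active keys clears a limit error is an assumption.

```bash
# Hypothetical helper: map an error response body ($1) to a suggested next step.
next_step() {
  local code

  # Assumption: "error_code" appears once, at error.details.error_code.
  code=$(printf '%s\n' "$1" |
    sed -n 's/.*"error_code"[[:space:]]*:[[:space:]]*"\([^"]*\)".*/\1/p' |
    head -n 1)

  case $code in
    # Assumption: having fewer active keys makes room for this one.
    org_api_key_limit_exceeded | workspace_api_key_limit_exceeded)
      echo reduce_active_keys ;;
    # Documented as safe to send again.
    api_key_requester_unconfirmed)
      echo retry ;;
    # Send from outside the sandbox or from an unrestricted one.
    sandbox_egress_restricted)
      echo change_environment ;;
    # No listed code: treat it as one of the general HTTP errors.
    *)
      echo see_http_errors ;;
  esac
}

next_step '{"error": {"details": {"error_code": "api_key_requester_unconfirmed"}}}'
# prints "retry"
```

Branching on `error_code` rather than the HTTP status matters here, because the two 403 errors share a status but only one of them is worth retrying unchanged.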

## Example

```bash
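# API_KEY_ID is the ID of the key to enable; ANTHROPIC_API_KEY authenticates the request.
# The request has no body, so Content-Length is 0.
curl "https://api.anthropic.com/v1/organizations/api_keys/$API_KEY_ID/enable" \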
    -X POST \
    -H 'Content-Length: 0' \
    -H 'anthropic-version: 2026-10-21' \
    -H "Authorization: Bearer $ANTHROPIC_API_KEY"
```

### Response (200)

```json
{
  "id": "apikey_01BcDeFgHjKmNpQrStUvWxYz",
  "created_at": "2024-10-30T23:58:27.427722Z",
  "created_by": {
    "id": "user_01WxYzAbCdEfGhJkMnPqRsTu",
    "type": "user"
  },
  "expires_at": "2024-10-30T23:58:27.427722Z",
  "key_type": "user",
  "name": "Developer Key",
  "partial_key_hint": "sk-ant-api03-R2D...igAA",
  "principal": {
    "type": "user_actor",
    "user_id": "user_01WxYzAbCdEfGhJkMnPqRsTu"
  },
  "scope": {
    "type": "workspace",
    "workspace_id": "wrkspc_01AbCdEfGhJkLmNpQrStUvWx"
  },
  "status": "active",
  "type": "api_key"
}
```
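
In a script, the same request can be wrapped so that it checks the HTTP status and retries only `api_key_requester_unconfirmed`, the error documented as safe to resend. This is a minimal sketch: the function name `enable_api_key`, the limit of three attempts, and the growing delay are assumptions, not API requirements.

```bash
# Hypothetical wrapper: enable the key with ID $1 and print the response body.
# Expects ANTHROPIC_API_KEY to be set in the environment.
enable_api_key() {
  local key_id=$1 attempt response http_code body

  # Assumption: three attempts are enough before giving up.
  for attempt in 1 2 3; do
    # -w appends the HTTP status code on its own final line.
    response=$(curl -sS -X POST \
      -H 'Content-Length: 0' \
      -H 'anthropic-version: 2026-10-21' \
      -H "Authorization: Bearer $ANTHROPIC_API_KEY" \
      -w '\n%{http_code}' \
      "https://api.anthropic.com/v1/organizations/api_keys/$key_id/enable") || return 1
    http_code=$(printf '%s\n' "$response" | tail -n 1)
    body=$(printf '%s\n' "$response" | sed '$d')

    if [ "$http_code" = 200 ]; then
      printf '%s\n' "$body"
      return 0
    fi

    case $body in
      # Assumption: wait 1 second, then 2 seconds, between attempts.
      *api_key_requester_unconfirmed*)
        if [ "$attempt" -lt 3 ]; then sleep "$attempt"; fi ;;
      # Any other error ends the loop without a retry.
      *) break ;;
    esac
  done

  printf 'enable failed (HTTP %s): %s\n' "$http_code" "$body" >&2
  return 1
}
```

Call it as `enable_api_key "$API_KEY_ID"`. On failure it writes the whole response body to standard error, so the `request_id` is available if you need to contact support.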