---
title: Enrollments
url: https://platform.claude.com/docs/en/api/beta/organization/academy/enrollments
---

# Enrollments

## List Academy Enrollments

**GET** `/v1/organizations/academy/enrollments`

List the Academy Enrollments of the organization's members. Each enrollment shows one member's progress in one Claude Academy course.

The list includes only current members' enrollments that count toward the organization. An enrollment usually counts toward the organization that the member was signed in to when they enrolled. An enrollment can leave the list without notice, such as when a member leaves the organization or deletes their Claude Academy data.
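
Because an enrollment can leave the list without notice, one way to detect a removal is to compare two complete listings. This is a minimal sketch, assuming you saved the `id` of every enrollment from each run to a text file, one per line. The function name and file layout are hypothetical.

```bash
# Hypothetical helper: print IDs in the previous snapshot ($1) that are
# missing from the current snapshot ($2). Assumes one `id` per line.
removed_enrollments() {
  # -F: literal strings, -x: whole lines, -v: lines with no match in $2.
  # grep exits 1 when it prints nothing, which here means "no removals".
  grep -Fxv -f "$2" "$1" || [ $? -eq 1 ]
}
```

For example, run `removed_enrollments ids-yesterday.txt ids-today.txt`. Compare only complete, unfiltered listings; a filtered or partial listing makes unchanged enrollments look removed.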

**Accepted credentials:** an Admin API key with the `read:academy` scope.

This endpoint is available to Claude Enterprise organizations only. It is not available to Claude Platform (Claude Console) organizations, or to organizations with HIPAA readiness enabled.

### Query parameters

- `limit: optional number`

  Number of items to return per page.

  Defaults to `20`. Ranges from `1` to `1000`.

  default: 20, minimum: 1, maximum: 1000

- `order: optional "asc" or "desc"`

  Sort direction. Defaults to `desc`, newest first.

  default: desc

  - `"asc"`

  - `"desc"`

- `order_by: optional "created_at" or "updated_at"`

  Timestamp field to sort by. Defaults to `created_at`. Enrollments with the same timestamp are sorted by `id`.

  default: created_at

  - `"created_at"`

  - `"updated_at"`

- `page: optional string`

  Set to the `next_page` token from the previous response to retrieve the next page.

  minLength: 1, maxLength: 1024

- `"updated_at[gt]": optional string`

  Return enrollments whose `updated_at` is after this RFC 3339 timestamp. Also set `order_by=updated_at`. You can combine `[gte]`, `[gt]`, `[lte]`, and `[lt]`. `[gte]` and `[gt]` also return enrollments updated slightly before the timestamp.

  format: date-time

- `"updated_at[gte]": optional string`

  Return enrollments whose `updated_at` is at or after this RFC 3339 timestamp. Also set `order_by=updated_at`. You can combine `[gte]`, `[gt]`, `[lte]`, and `[lt]`. `[gte]` and `[gt]` also return enrollments updated slightly before the timestamp.

  format: date-time

- `"updated_at[lt]": optional string`

  Return enrollments whose `updated_at` is before this RFC 3339 timestamp. Also set `order_by=updated_at`. You can combine `[gte]`, `[gt]`, `[lte]`, and `[lt]`. `[gte]` and `[gt]` also return enrollments updated slightly before the timestamp.

  format: date-time

- `"updated_at[lte]": optional string`

  Return enrollments whose `updated_at` is at or before this RFC 3339 timestamp. Also set `order_by=updated_at`. You can combine `[gte]`, `[gt]`, `[lte]`, and `[lt]`. `[gte]` and `[gt]` also return enrollments updated slightly before the timestamp.

  format: date-time
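
These parameters can be combined to request a time window, oldest update first. This is a minimal sketch that reuses the URL and headers from this page's example request. The function name and the page size of `100` are hypothetical choices.

```bash
# Hypothetical helper: fetch the first page of enrollments updated from $1
# up to, but not including, $2. Both arguments are RFC 3339 timestamps.
list_updated_between() {
  # --get sends the --data-urlencode pairs as the query string.
  # curl encodes only the value of each pair.
  curl -sS --fail --get https://api.anthropic.com/v1/organizations/academy/enrollments \
      -H 'anthropic-version: 2026-10-21' \
      -H "Authorization: Bearer $ANTHROPIC_API_KEY" \
      --data-urlencode 'order_by=updated_at' \
      --data-urlencode 'order=asc' \
      --data-urlencode 'limit=100' \
      --data-urlencode "updated_at[gte]=$1" \
      --data-urlencode "updated_at[lt]=$2"
}
```

For example, run `list_updated_between 2026-12-01T00:00:00Z 2026-12-08T00:00:00Z`. Encoding the value matters for offsets such as `+01:00`, because an unencoded `+` in a query string is commonly decoded as a space.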

### Headers

- `"anthropic-version": optional string`

  The version of the Claude API you want to use.

  Read more about [versioning and our version history](https://platform.claude.com/docs/en/api/versioning?sdk=http).

- `"anthropic-beta": optional array of AnthropicBeta`

  Optional header to specify the beta version(s) you want to use.

  - `string`

  - `"computer-use-2024-10-22"`

  - `"computer-use-2025-01-24"`

  - `"output-128k-2025-02-19"`

  - `"mcp-client-2025-04-04"`

  - `"mcp-client-2025-11-20"`

  - `"dev-full-thinking-2025-05-14"`

  - `"interleaved-thinking-2025-05-14"`

  - `"code-execution-2025-05-22"`

  - `"context-1m-2025-08-07"`

  - `"context-management-2025-06-27"`

  - `"model-context-window-exceeded-2025-08-26"`

  - `"fast-mode-2026-02-01"`

  - `"output-300k-2026-03-24"`

  - `"user-profiles-2026-03-24"`

  - `"user-profiles-2026-08-18"`

  - `"user-profiles-2026-09-04"`

  - `"advisor-tool-2026-03-01"`

  - `"managed-agents-2026-04-01"`

  - `"dreaming-2026-04-21"`

  - `"thinking-token-count-2026-05-13"`

  - `"server-side-fallback-2026-06-01"`

  - `"server-side-fallback-2026-07-01"`

  - `"fallback-credit-2026-06-01"`

  - `"fallback-credit-2026-07-01"`

  - `"agent-memory-2026-07-22"`

  - `"mid-conversation-tool-changes-2026-07-01"`

  - `"compact-2026-01-12"`

  - `"computer-use-2025-11-24"`

  - `"mcp-tunnels-2026-06-22"`

  - `"structured-outputs-2025-11-13"`

  - `"task-budgets-2026-03-13"`

  - `"thinking-display-updates-2026-08-18"`

  - `"mid-conversation-output-config-2026-07-01"`

  - `"thinking-binding-controls-2026-08-01"`

  - `"mid-conversation-system-clear-at-2026-08-21"`

  - `"compact-2026-09-04"`

  - `"inline-tools-2026-09-15"`

  - `"mcp-client-2026-09-15"`

  - `"ce-plugins-2026-09-01"`

  - `"spend-limit-reads-2026-09-26"`

  - `"telemetry-destinations-2026-08-11"`

  - `"webhooks-2026-10-07"`

  - `"admin-user-sign-out-2026-10-08"`

  - `"message-threads-2026-08-12"`

  - `"analytics-usage-cost-2026-08-24"`

  - `"experimental-claude-tag-2026-10-21"`

  - `"admin-ip-allowlist-2026-10-22"`

  - `"ce-claude-code-managed-settings-2026-10-06"`

  - `"ce-connectors-2026-09-16"`

  - `"ce-project-tags-2026-10-09"`

  - `"efs-2026-10-01"`

  - `"google-managed-data-controls-2026-09-01"`

  - `"mcp-client-2026-11-21"`

  - `"platform-efs-attestation-2026-11-05"`

  - `"resumption-2026-10-08"`

  - `"thinking-display-titles-2026-12-01"`

  - `"user-profiles-billing-2026-10-01"`
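
The `anthropic-beta` header is optional, and this page does not say that the endpoint needs any particular value. This minimal sketch sends the header only when you pass beta names. It assumes that several names go in one comma-separated header value; the function name is hypothetical.

```bash
# Hypothetical helper: list enrollments, sending any arguments as beta names.
list_with_betas() {
  local betas
  # Join the arguments with commas (assumed format for multiple betas).
  betas=$(IFS=,; printf '%s' "$*")

  # Reuse the positional parameters to build curl's header arguments.
  set -- -H 'anthropic-version: 2026-10-21' \
         -H "Authorization: Bearer $ANTHROPIC_API_KEY"
  if [ -n "$betas" ]; then
    set -- "$@" -H "anthropic-beta: $betas"
  fi

  curl -sS --fail "$@" https://api.anthropic.com/v1/organizations/academy/enrollments
}
```

With no arguments, `list_with_betas` omits the header.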

### Returns

- `data: array of BetaAcademyEnrollment`

  - `type: "academy_enrollment"`

    default: academy_enrollment

  - `id: string`

    Tagged ID of the enrollment (`acen_` prefix).

  - `actor: BetaAcademyEnrollmentActor`

    The member this enrollment belongs to. Check `type` before reading the other fields, because other actor types can be added.

    - `BetaAcademyEnrollmentUserActor object`

      The member this enrollment belongs to.

      - `type: "user_actor"`

        default: user_actor

      - `email_address: string or null`

        The member's email address; null if the member has no verified address.

      - `user_id: string`

        Tagged ID of the user (`user_` prefix).

  - `badge_issued_at: string or null`

    RFC 3339 timestamp of when the member's badge for the course was issued; null while the member has no badge.

    format: date-time

  - `course_id: string`

    ID of the course (`acco_` prefix).

  - `course_title: string or null`

    The course's current title, in English; null when the course is no longer offered to the organization.

  - `created_at: string`

    RFC 3339 timestamp of when the member first enrolled.

    format: date-time

  - `status: BetaAcademyEnrollmentStatus`

    The member's progress in the course. Treat a `type` that you do not recognize as not completed.

    - `BetaAcademyEnrollmentEnrolledStatus object`

      The member has enrolled.

      - `type: "enrolled"`

        default: enrolled

    - `BetaAcademyEnrollmentInProgressStatus object`

      The member has started a lesson.

      - `type: "in_progress"`

        default: in_progress

    - `BetaAcademyEnrollmentCompletedStatus object`

      The member has completed the course.

      - `type: "completed"`

        default: completed

      - `completed_at: string or null`

        RFC 3339 timestamp of when the member completed the course; null when the date is not known.

        format: date-time

    - `BetaAcademyEnrollmentWithdrawnStatus object`

      The member has withdrawn from the course.

      - `type: "withdrawn"`

        default: withdrawn

  - `updated_at: string`

    RFC 3339 timestamp of the most recent of these events: Claude Academy recorded the enrollment, `status` or `badge_issued_at` changed, or the member moved the enrollment to this organization.

    format: date-time

- `next_page: string or null`

  Token to provide as `page` in the next request to retrieve the next page of data.
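
To read every enrollment, pass each `next_page` token back as `page`. This is a minimal sketch, assuming `jq` is installed, a null `next_page` marks the last page, and `limit` should be repeated on each request. The function name is hypothetical.

```bash
# Hypothetical helper: print every enrollment as one JSON object per line.
list_all_enrollments() {
  local page='' body
  while :; do
    # Build the query; add `page` only after the first request.
    set -- --data-urlencode 'limit=1000'
    if [ -n "$page" ]; then
      set -- "$@" --data-urlencode "page=$page"
    fi

    body=$(curl -sS --fail --get \
        https://api.anthropic.com/v1/organizations/academy/enrollments \
        -H 'anthropic-version: 2026-10-21' \
        -H "Authorization: Bearer $ANTHROPIC_API_KEY" \
        "$@") || return 1

    printf '%s\n' "$body" | jq -c '.data[]'

    # Assumption: a null next_page means there are no more pages.
    page=$(printf '%s\n' "$body" | jq -r '.next_page // empty')
    [ -n "$page" ] || break
  done
}
```

For example, run `list_all_enrollments > enrollments.jsonl`. The function returns a nonzero status if a request fails, so check it before you treat the output as complete.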

### Example

```bash
# ANTHROPIC_API_KEY must hold an Admin API key with the read:academy scope.
curl https://api.anthropic.com/v1/organizations/academy/enrollments \
    -H 'anthropic-version: 2026-10-21' \
    -H "Authorization: Bearer $ANTHROPIC_API_KEY"
```

#### Response (200)

```json
{
  "data": [
    {
      "id": "acen_01HXYZABCDEFGH",
      "actor": {
        "email_address": "user@example.com",
        "type": "user_actor",
        "user_id": "user_01WxYzAbCdEfGhJkMnPqRsTu"
      },
      "badge_issued_at": "2026-12-08T18:04:10Z",
      "course_id": "acco_tk9do23ky8ac",
      "course_title": "Claude Code 101",
      "created_at": "2026-12-03T16:20:00Z",
      "status": {
        "type": "enrolled"
      },
      "type": "academy_enrollment",
      "updated_at": "2026-12-08T18:04:10Z"
    }
  ],
  "next_page": "next_page"
}
```
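
A response like this one can be flattened into a tab-separated summary. This is a minimal sketch, assuming `jq` is installed. The function name, the column choice, and the fallbacks for null fields are hypothetical.

```bash
# Hypothetical helper: read one response page on stdin and print
# id, course, status type, and badge time as tab-separated columns.
summarize_page() {
  # course_title is null when the course is no longer offered, so fall back
  # to course_id. "no badge" is a placeholder chosen for this sketch.
  jq -r '.data[]
    | [.id,
       (.course_title // .course_id),
       .status.type,
       (.badge_issued_at // "no badge")]
    | @tsv'
}
```

For example, run `summarize_page < response.json`, where `response.json` is a saved response body.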

## Domain types

### Beta Academy Enrollment

- `BetaAcademyEnrollment object`

  One member's record in one Claude Academy course.

  - `type: "academy_enrollment"`

    default: academy_enrollment

  - `id: string`

    Tagged ID of the enrollment (`acen_` prefix).

  - `actor: BetaAcademyEnrollmentActor`

    The member this enrollment belongs to. Check `type` before reading the other fields, because other actor types can be added.

    - `BetaAcademyEnrollmentUserActor object`

      The member this enrollment belongs to.

      - `type: "user_actor"`

        default: user_actor

      - `email_address: string or null`

        The member's email address; null if the member has no verified address.

      - `user_id: string`

        Tagged ID of the user (`user_` prefix).

  - `badge_issued_at: string or null`

    RFC 3339 timestamp of when the member's badge for the course was issued; null while the member has no badge.

    format: date-time

  - `course_id: string`

    ID of the course (`acco_` prefix).

  - `course_title: string or null`

    The course's current title, in English; null when the course is no longer offered to the organization.

  - `created_at: string`

    RFC 3339 timestamp of when the member first enrolled.

    format: date-time

  - `status: BetaAcademyEnrollmentStatus`

    The member's progress in the course. Treat a `type` that you do not recognize as not completed.

    - `BetaAcademyEnrollmentEnrolledStatus object`

      The member has enrolled.

      - `type: "enrolled"`

        default: enrolled

    - `BetaAcademyEnrollmentInProgressStatus object`

      The member has started a lesson.

      - `type: "in_progress"`

        default: in_progress

    - `BetaAcademyEnrollmentCompletedStatus object`

      The member has completed the course.

      - `type: "completed"`

        default: completed

      - `completed_at: string or null`

        RFC 3339 timestamp of when the member completed the course; null when the date is not known.

        format: date-time

    - `BetaAcademyEnrollmentWithdrawnStatus object`

      The member has withdrawn from the course.

      - `type: "withdrawn"`

        default: withdrawn

  - `updated_at: string`

    RFC 3339 timestamp of the most recent of these events: Claude Academy recorded the enrollment, `status` or `badge_issued_at` changed, or the member moved the enrollment to this organization.

    format: date-time
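
`updated_at` can serve as a cursor for incremental sync. The `[gte]` and `[gt]` filters also return enrollments updated slightly before the timestamp, so expect repeats and merge by `id`. This is a minimal sketch, assuming `jq` is installed and each file holds one enrollment object per line. The function names are hypothetical.

```bash
# Hypothetical helper: merge stored records ($1) with newly fetched ones ($2).
# Files are read in order, so a fetched record replaces a stored one by id.
merge_enrollments() {
  jq -c -n 'reduce inputs as $e ({}; .[$e.id] = $e) | .[]' "$1" "$2"
}

# Hypothetical helper: print the newest updated_at in a file of fetched records,
# for use as the next updated_at[gte] value. Prints nothing for an empty file.
next_cursor() {
  # Fetch with order_by=updated_at and order=asc, so the last record is the newest.
  jq -r -s '.[-1].updated_at // empty' "$1"
}
```

An enrollment that leaves the list does not appear in a filtered response, so this merge never removes records. A periodic full listing covers that case.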

### Beta Academy Enrollment Actor

- `BetaAcademyEnrollmentActor = BetaAcademyEnrollmentUserActor`

  - `BetaAcademyEnrollmentUserActor object`

    The member this enrollment belongs to.

    - `type: "user_actor"`

      default: user_actor

    - `email_address: string or null`

      The member's email address; null if the member has no verified address.

    - `user_id: string`

      Tagged ID of the user (`user_` prefix).
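
Other actor types can be added, so read `email_address` and `user_id` only after checking `type`. This is a minimal sketch, assuming `jq` is installed and enrollment objects arrive on stdin. The function name and the label for unrecognized types are hypothetical.

```bash
# Hypothetical helper: print one label per enrollment object on stdin.
actor_label() {
  # For user_actor, prefer the email address and fall back to user_id when
  # it is null. For any other type, read no other actor fields.
  jq -r 'if .actor.type == "user_actor"
         then (.actor.email_address // .actor.user_id)
         else "unrecognized actor type: " + .actor.type
         end'
}
```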

### Beta Academy Enrollment Completed Status

- `BetaAcademyEnrollmentCompletedStatus object`

  The member has completed the course.

  - `type: "completed"`

    default: completed

  - `completed_at: string or null`

    RFC 3339 timestamp of when the member completed the course; null when the date is not known.

    format: date-time

### Beta Academy Enrollment Enrolled Status

- `BetaAcademyEnrollmentEnrolledStatus object`

  The member has enrolled.

  - `type: "enrolled"`

    default: enrolled

### Beta Academy Enrollment In Progress Status

- `BetaAcademyEnrollmentInProgressStatus object`

  The member has started a lesson.

  - `type: "in_progress"`

    default: in_progress

### Beta Academy Enrollment Status

- `BetaAcademyEnrollmentStatus = BetaAcademyEnrollmentEnrolledStatus or BetaAcademyEnrollmentInProgressStatus or BetaAcademyEnrollmentCompletedStatus or BetaAcademyEnrollmentWithdrawnStatus`

  - `BetaAcademyEnrollmentEnrolledStatus object`

    The member has enrolled.

    - `type: "enrolled"`

      default: enrolled

  - `BetaAcademyEnrollmentInProgressStatus object`

    The member has started a lesson.

    - `type: "in_progress"`

      default: in_progress

  - `BetaAcademyEnrollmentCompletedStatus object`

    The member has completed the course.

    - `type: "completed"`

      default: completed

    - `completed_at: string or null`

      RFC 3339 timestamp of when the member completed the course; null when the date is not known.

      format: date-time

  - `BetaAcademyEnrollmentWithdrawnStatus object`

    The member has withdrawn from the course.

    - `type: "withdrawn"`

      default: withdrawn
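
Test for `completed` explicitly so that every other `type`, including one you do not recognize, counts as not completed. This is a minimal sketch, assuming `jq` is installed and enrollment objects arrive on stdin. The function name and output labels are hypothetical.

```bash
# Hypothetical helper: print a completion label per enrollment on stdin.
completion_label() {
  # completed_at can be null even when the status is completed.
  # enrolled, in_progress, withdrawn, and unknown types take the else branch.
  jq -r 'if .status.type == "completed"
         then "completed: " + (.status.completed_at // "date unknown")
         else "not completed"
         end'
}
```

Check `type` rather than `completed_at` to decide completion, because a null `completed_at` means only that the date is not known.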

### Beta Academy Enrollment User Actor

- `BetaAcademyEnrollmentUserActor object`

  The member this enrollment belongs to.

  - `type: "user_actor"`

    default: user_actor

  - `email_address: string or null`

    The member's email address; null if the member has no verified address.

  - `user_id: string`

    Tagged ID of the user (`user_` prefix).

### Beta Academy Enrollment Withdrawn Status

- `BetaAcademyEnrollmentWithdrawnStatus object`

  The member has withdrawn from the course.

  - `type: "withdrawn"`

    default: withdrawn