---
title: Environments
url: https://platform.claude.com/docs/en/api/beta/environments
---

# Environments

## Create Environment

**POST** `/v1/environments`

Create a new environment with the specified configuration.

### Headers

- `"anthropic-version": optional string`

  The version of the Claude API you want to use.

  Read more in the [versioning guide and version history](https://platform.claude.com/docs/en/api/versioning?sdk=http).

- `"anthropic-beta": optional array of AnthropicBeta`

  Optional header to specify the beta version(s) you want to use.

  - `string`

  - `"computer-use-2024-10-22"`

  - `"computer-use-2025-01-24"`

  - `"output-128k-2025-02-19"`

  - `"mcp-client-2025-04-04"`

  - `"mcp-client-2025-11-20"`

  - `"dev-full-thinking-2025-05-14"`

  - `"interleaved-thinking-2025-05-14"`

  - `"code-execution-2025-05-22"`

  - `"context-1m-2025-08-07"`

  - `"context-management-2025-06-27"`

  - `"model-context-window-exceeded-2025-08-26"`

  - `"fast-mode-2026-02-01"`

  - `"output-300k-2026-03-24"`

  - `"user-profiles-2026-03-24"`

  - `"user-profiles-2026-08-18"`

  - `"user-profiles-2026-09-04"`

  - `"advisor-tool-2026-03-01"`

  - `"managed-agents-2026-04-01"`

  - `"dreaming-2026-04-21"`

  - `"thinking-token-count-2026-05-13"`

  - `"server-side-fallback-2026-06-01"`

  - `"server-side-fallback-2026-07-01"`

  - `"fallback-credit-2026-06-01"`

  - `"fallback-credit-2026-07-01"`

  - `"agent-memory-2026-07-22"`

  - `"mid-conversation-tool-changes-2026-07-01"`

  - `"compact-2026-01-12"`

  - `"computer-use-2025-11-24"`

  - `"mcp-tunnels-2026-06-22"`

  - `"structured-outputs-2025-11-13"`

  - `"task-budgets-2026-03-13"`

  - `"thinking-display-updates-2026-08-18"`

  - `"mid-conversation-output-config-2026-07-01"`

  - `"thinking-binding-controls-2026-08-01"`

  - `"mid-conversation-system-clear-at-2026-08-21"`

  - `"compact-2026-09-04"`

  - `"inline-tools-2026-09-15"`

  - `"mcp-client-2026-09-15"`

  - `"ce-plugins-2026-09-01"`

  - `"spend-limit-reads-2026-09-26"`

  - `"telemetry-destinations-2026-08-11"`

  - `"webhooks-2026-10-07"`

  - `"admin-user-sign-out-2026-10-08"`

  - `"message-threads-2026-08-12"`

  - `"analytics-usage-cost-2026-08-24"`

  - `"experimental-claude-tag-2026-10-21"`

  - `"admin-ip-allowlist-2026-10-22"`

  - `"ce-claude-code-managed-settings-2026-10-06"`

  - `"ce-connectors-2026-09-16"`

  - `"ce-project-tags-2026-10-09"`

  - `"efs-2026-10-01"`

  - `"google-managed-data-controls-2026-09-01"`

  - `"mcp-client-2026-11-21"`

  - `"platform-efs-attestation-2026-11-05"`

  - `"resumption-2026-10-08"`

  - `"thinking-display-titles-2026-12-01"`

  - `"user-profiles-billing-2026-10-01"`

- `"anthropic-workspace-id": optional string`

  Optional header to select the Workspace for this request. The value is a Workspace ID (for example, `wrkspc_011CZkZaBF1tNoB5wlCeusgy`).

  This header is needed only for credentials that can act on more than one Workspace. A credential that belongs to a specific Workspace may omit it; if the header is sent, it must match that Workspace.
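
These headers repeat on every request, so a small wrapper can set them once. The following is a minimal sketch: `anthropic_curl`, `EXTRA_BETAS`, and `ANTHROPIC_WORKSPACE_ID` are hypothetical names, and several beta values are joined with commas in one header. The version, beta, and authorization values are the ones used in this page's curl examples.

```bash
# Hypothetical wrapper that adds the shared headers to any curl call.
# EXTRA_BETAS and ANTHROPIC_WORKSPACE_ID are assumed variable names.
anthropic_curl() {
  local betas='managed-agents-2026-04-01'

  # Multiple beta values go in one comma-separated header.
  if [ -n "${EXTRA_BETAS:-}" ]; then
    betas="$betas,$EXTRA_BETAS"
  fi

  # Send the Workspace header only when a Workspace ID is set.
  if [ -n "${ANTHROPIC_WORKSPACE_ID:-}" ]; then
    set -- -H "anthropic-workspace-id: $ANTHROPIC_WORKSPACE_ID" "$@"
  fi

  curl -sS \
    -H 'anthropic-version: 2026-10-21' \
    -H "anthropic-beta: $betas" \
    -H "Authorization: Bearer $ANTHROPIC_API_KEY" \
    "$@"
}

# Usage: anthropic_curl https://api.anthropic.com/v1/environments
```

Leaving `ANTHROPIC_WORKSPACE_ID` unset suits a credential that belongs to a single Workspace, since the header is then omitted.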

### Body parameters

- `name: string`

  Human-readable name for the environment

  minLength: 1, maxLength: 256

- `config: optional BetaCloudConfigParams or BetaSelfHostedConfigParams or null`

  Environment configuration

  - `BetaCloudConfigParams object`

    Request parameters for a `cloud` environment configuration.

    Fields default to `null`; on update, omitted fields keep their existing values.

    - `type: "cloud"`

      Environment type

    - `networking: optional BetaUnrestrictedNetwork or BetaLimitedNetworkParams or null`

      Network configuration policy. Omit on update to preserve the existing value.

      - `BetaUnrestrictedNetwork object`

        Unrestricted network access.

        - `type: "unrestricted"`

          Network policy type

      - `BetaLimitedNetworkParams object`

        Request parameters for `limited` network access.

        Fields default to `null`; on update, omitted fields keep their existing values.

        - `type: "limited"`

          Network policy type

        - `allow_mcp_servers: optional boolean or null`

          Permits outbound access to MCP server endpoints configured on the agent, beyond those listed in the `allowed_hosts` array. Defaults to `false`.

        - `allow_package_managers: optional boolean or null`

          Permits outbound access to public package registries (PyPI, npm, etc.) beyond those listed in the `allowed_hosts` array. Defaults to `false` on creation. Must be `true` when `packages` is specified.

        - `allowed_hosts: optional array of string or null`

          Specifies domains the container can reach.

    - `packages: optional BetaPackagesParams or null`

      Package manager configuration. Under `limited` networking, requires `networking.allow_package_managers` to be `true`. Omit on update to preserve the existing value.

      - `type: optional "packages"`

        Package configuration type

        default: packages

      - `apt: optional array of string or null`

        Ubuntu/Debian packages to install

      - `cargo: optional array of string or null`

        Rust packages to install

      - `gem: optional array of string or null`

        Ruby packages to install

      - `go: optional array of string or null`

        Go packages to install

      - `npm: optional array of string or null`

        Node.js packages to install

      - `pip: optional array of string or null`

        Python packages to install

  - `BetaSelfHostedConfigParams object`

    Request parameters for a `self_hosted` environment configuration.

    - `type: "self_hosted"`

      Environment type

- `description: optional string or null`

  Optional description of the environment

  maxLength: 1024

- `metadata: optional map[string]`

  User-provided metadata key-value pairs

- `scope: optional "organization" or "account" or null`

  The visibility scope for this environment. `organization` makes the environment visible to all accounts. `account` restricts visibility to the owning account. API organizations support only `organization`; `account` is rejected. If omitted, the default depends on the organization type.

  - `"organization"`

  - `"account"`
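
The length limits and the rule linking `packages` to `allow_package_managers` can be checked before a request is sent. This is a minimal client-side sketch: `check_env_params` and its positional arguments are hypothetical, and it assumes the shell's string length matches how the API counts length. The server remains the authority on validation.

```bash
# Hypothetical pre-flight check for the body parameter constraints.
# Arguments: name, description, networking type,
#            allow_package_managers value, number of packages requested.
check_env_params() {
  local name="$1"
  local description="$2"
  local networking="$3"
  local allow_pm="$4"
  local package_count="$5"

  # Assumption: ${#var} counts length the same way the API does.
  if [ "${#name}" -lt 1 ] || [ "${#name}" -gt 256 ]; then
    echo 'name must be 1 to 256 characters' >&2
    return 1
  fi

  if [ "${#description}" -gt 1024 ]; then
    echo 'description must be at most 1024 characters' >&2
    return 1
  fi

  # Packages under limited networking need access to package registries.
  if [ "$networking" = 'limited' ] && [ "$package_count" -gt 0 ] && [ "$allow_pm" != 'true' ]; then
    echo 'packages require allow_package_managers=true under limited networking' >&2
    return 1
  fi

  echo 'ok'
}

# Usage: check_env_params python-data-analysis 'Data tools' limited true 2
```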

### Returns

- `BetaEnvironment object`

  Unified Environment resource for both cloud and self-hosted environments.

  - `type: "environment"`

    The type of object (always `environment`)

    default: environment

  - `id: string`

    Environment identifier (e.g., `env_...`)

  - `archived_at: string or null`

    RFC 3339 timestamp when the environment was archived, or `null` if it is not archived

  - `config: BetaCloudConfig or BetaSelfHostedConfig`

    Environment configuration (either Anthropic Cloud or self-hosted)

    - `BetaCloudConfig object`

      `cloud` environment configuration.

      - `type: "cloud"`

        Environment type

      - `networking: BetaUnrestrictedNetwork or BetaLimitedNetwork`

        Network configuration policy.

        - `BetaUnrestrictedNetwork object`

          Unrestricted network access.

          - `type: "unrestricted"`

            Network policy type

        - `BetaLimitedNetwork object`

          Limited network access.

          - `type: "limited"`

            Network policy type

          - `allow_mcp_servers: boolean`

            Permits outbound access to MCP server endpoints configured on the agent, beyond those listed in the `allowed_hosts` array.

          - `allow_package_managers: boolean`

            Permits outbound access to public package registries (PyPI, npm, etc.) beyond those listed in the `allowed_hosts` array.

          - `allowed_hosts: array of string`

            Specifies domains the container can reach.

      - `packages: BetaPackages`

        Package manager configuration.

        - `type: optional "packages"`

          Package configuration type

          default: packages

        - `apt: array of string`

          Ubuntu/Debian packages to install

        - `cargo: array of string`

          Rust packages to install

        - `gem: array of string`

          Ruby packages to install

        - `go: array of string`

          Go packages to install

        - `npm: array of string`

          Node.js packages to install

        - `pip: array of string`

          Python packages to install

    - `BetaSelfHostedConfig object`

      Configuration for self-hosted environments.

      - `type: "self_hosted"`

        Environment type

  - `created_at: string`

    RFC 3339 timestamp when the environment was created

  - `description: string or null`

    User-provided description for the environment; `null` when unset

  - `metadata: map[string]`

    User-provided metadata key-value pairs

  - `name: string`

    Human-readable name for the environment

  - `updated_at: string`

    RFC 3339 timestamp when the environment was last updated

  - `scope: optional "organization" or "account"`

    The visibility scope for this environment. `organization` means visible to all accounts. `account` means visible only to the owning account.

    - `"organization"`

    - `"account"`
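
Because `config` is a union, a client should read `config.type` before looking for `networking` or `packages`. The sketch below branches on that value; `describe_config` is a hypothetical helper, and it uses text matching instead of a JSON parser, assuming no `metadata` entry uses the key `type` with one of these values.

```bash
# Hypothetical helper: reads one BetaEnvironment JSON object on stdin.
describe_config() {
  local kind
  # Assumption: only config.type holds the value "cloud" or "self_hosted".
  kind=$(grep -Eo '"type"[[:space:]]*:[[:space:]]*"(cloud|self_hosted)"' | head -n 1 | cut -d '"' -f 4)

  case "$kind" in
    cloud)       echo 'cloud: config has networking and packages' ;;
    self_hosted) echo 'self_hosted: config has only type' ;;
    *)           echo 'unknown config type' >&2; return 1 ;;
  esac
}

# Usage: describe_config < environment.json
```

Where `jq` is available, `jq -r '.config.type'` reads the field directly and avoids that assumption.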

### Errors

Any method can also return the general [HTTP errors](https://platform.claude.com/docs/en/api/errors?sdk=http).

Each code below is the value of `error.details.error_code` in the response body.

- `claude_code_key_creator_not_member` (HTTP status 400)

  The API key belongs to the Claude Code workspace, and the user who created it is no longer a member of the organization or of that workspace.

- `organization_on_hold` (HTTP status 400)

  Anthropic has disabled the organization for trust and safety reasons. An organization disabled for any other reason, such as billing, does not get this code. `appeal_url`, when present, is where the organization can appeal.

- `environment_create_disabled` (HTTP status 403)

  Anthropic has disabled environment creation for this organization. Existing environments continue to work.
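
A client can branch on `error.details.error_code` rather than on the HTTP status alone, since two of these codes share status 400. A minimal sketch, assuming the key `error_code` appears once in the body; `explain_error` and its messages are hypothetical.

```bash
# Hypothetical helper: reads an error response body on stdin.
explain_error() {
  local code
  # Assumption: "error_code" appears only under error.details.
  code=$(sed -n 's/.*"error_code"[[:space:]]*:[[:space:]]*"\([^"]*\)".*/\1/p' | head -n 1)

  case "$code" in
    claude_code_key_creator_not_member) echo 'key creator is no longer a member' ;;
    organization_on_hold)               echo 'organization is on hold' ;;
    environment_create_disabled)        echo 'environment creation is disabled' ;;
    *)                                  echo 'general HTTP error' ;;
  esac
}

# Usage: explain_error < error.json
```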

### Example

```bash
# Create a cloud environment with limited networking and two pip packages.
curl https://api.anthropic.com/v1/environments \
    -H 'Content-Type: application/json' \
    -H 'anthropic-version: 2026-10-21' \
    -H 'anthropic-beta: managed-agents-2026-04-01' \
    -H "Authorization: Bearer $ANTHROPIC_API_KEY" \
    -d '{
          "name": "python-data-analysis",
          "config": {
            "type": "cloud",
            "networking": {
              "type": "limited",
              "allow_package_managers": true,
              "allowed_hosts": [
                "api.example.com"
              ]
            },
            "packages": {
              "pip": [
                "pandas",
                "numpy"
              ]
            }
          },
          "description": "Python environment with data-analysis packages."
        }'
```

#### Response (200)

```json
{
  "id": "env_011CZkZ9X2dpNyB7HsEFoRfW",
  "archived_at": null,
  "config": {
    "networking": {
      "allow_mcp_servers": false,
      "allow_package_managers": true,
      "allowed_hosts": [
        "api.example.com"
      ],
      "type": "limited"
    },
    "packages": {
      "apt": [],
      "cargo": [],
      "gem": [],
      "go": [],
      "npm": [],
      "pip": [
        "pandas",
        "numpy"
      ],
      "type": "packages"
    },
    "type": "cloud"
  },
  "created_at": "2026-03-15T10:00:00Z",
  "description": "Python environment with data-analysis packages.",
  "metadata": {},
  "name": "python-data-analysis",
  "type": "environment",
  "updated_at": "2026-03-15T10:00:00Z",
  "scope": "organization"
}
```
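
A self-hosted environment uses the other `config` variant, which takes only `type`. The following is a minimal sketch of that request with `scope` and `metadata` set; the function name, environment name, and metadata entry are hypothetical, and string metadata values are an assumption based on the `map[string]` type.

```bash
# Hypothetical helper: creates a self_hosted environment.
# The name and metadata are placeholders; string metadata values are assumed.
create_self_hosted_env() {
  curl -sS https://api.anthropic.com/v1/environments \
    -H 'Content-Type: application/json' \
    -H 'anthropic-version: 2026-10-21' \
    -H 'anthropic-beta: managed-agents-2026-04-01' \
    -H "Authorization: Bearer $ANTHROPIC_API_KEY" \
    -d '{
          "name": "example-self-hosted",
          "config": { "type": "self_hosted" },
          "scope": "organization",
          "metadata": { "team": "example" }
        }'
}

# Usage: create_self_hosted_env
```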

### Example (Claude Platform on AWS)

```bash
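# --aws-sigv4 requires curl 7.75.0 or later.
# x-amz-security-token is needed only with temporary AWS credentials.
curl "https://aws-external-anthropic.$AWS_REGION.api.aws/v1/environments" \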
    -H 'Content-Type: application/json' \
    -H 'anthropic-version: 2026-10-21' \
    -H 'anthropic-beta: managed-agents-2026-04-01' \
    --aws-sigv4 "aws:amz:$AWS_REGION:aws-external-anthropic" \
    --user "$AWS_ACCESS_KEY_ID:$AWS_SECRET_ACCESS_KEY" \
    -H "x-amz-security-token: $AWS_SESSION_TOKEN" \
    -H "anthropic-workspace-id: $ANTHROPIC_AWS_WORKSPACE_ID" \
    -d '{
          "name": "python-data-analysis",
          "config": {
            "type": "cloud",
            "networking": {
              "type": "limited",
              "allow_package_managers": true,
              "allowed_hosts": [
                "api.example.com"
              ]
            },
            "packages": {
              "pip": [
                "pandas",
                "numpy"
              ]
            }
          },
          "description": "Python environment with data-analysis packages."
        }'
```

### Example (Google Cloud, Anthropic managed)

```bash
curl "https://claude.googleapis.com/v1/projects/$ANTHROPIC_GOOGLE_CLOUD_PROJECT/locations/global/workspaces/$ANTHROPIC_GOOGLE_CLOUD_WORKSPACE_ID/invoke/v1/environments" \
    -H 'Content-Type: application/json' \
    -H 'anthropic-version: 2026-10-21' \
    -H 'anthropic-beta: managed-agents-2026-04-01' \
    -H "Authorization: Bearer $(gcloud auth application-default print-access-token)" \
    -d '{
          "name": "python-data-analysis",
          "config": {
            "type": "cloud",
            "networking": {
              "type": "limited",
              "allow_package_managers": true,
              "allowed_hosts": [
                "api.example.com"
              ]
            },
            "packages": {
              "pip": [
                "pandas",
                "numpy"
              ]
            }
          },
          "description": "Python environment with data-analysis packages."
        }'
```
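
The three platform examples send the same body and differ in URL prefix and authentication. As a minimal sketch, the URL can be selected in one place; `environments_url` and the platform labels `anthropic`, `aws`, and `gcp` are hypothetical, while the URLs and variable names come from the examples above.

```bash
# Hypothetical helper: prints the environments URL for a platform label.
# Authentication differs per platform and is not handled here.
environments_url() {
  case "$1" in
    anthropic)
      echo 'https://api.anthropic.com/v1/environments' ;;
    aws)
      echo "https://aws-external-anthropic.$AWS_REGION.api.aws/v1/environments" ;;
    gcp)
      echo "https://claude.googleapis.com/v1/projects/$ANTHROPIC_GOOGLE_CLOUD_PROJECT/locations/global/workspaces/$ANTHROPIC_GOOGLE_CLOUD_WORKSPACE_ID/invoke/v1/environments" ;;
    *)
      echo "unknown platform: $1" >&2
      return 1 ;;
  esac
}

# Usage: environments_url aws
```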

## List Environments

**GET** `/v1/environments`

List environments. Results are paginated with a cursor.

### Query parameters

- `include_archived: optional boolean`

  Include archived environments in the response

  default: false

- `limit: optional number`

  Maximum number of environments to return

  default: 20, minimum: 1, maximum: 1000

- `page: optional string`

  Opaque pagination cursor. Pass the `next_page` value from the previous response.
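
These parameters go in the query string, and the cursor should be URL-encoded because it can contain characters such as `=`. A minimal sketch using curl's `-G` and `--data-urlencode` options; `list_environments` and its positional arguments are hypothetical.

```bash
# Hypothetical helper. Arguments: limit, include_archived, optional page cursor.
list_environments() {
  local limit="$1"
  local include_archived="$2"
  local page="${3:-}"

  set -- --data-urlencode "limit=$limit" \
         --data-urlencode "include_archived=$include_archived"

  # Omit the page parameter entirely on the first request.
  if [ -n "$page" ]; then
    set -- "$@" --data-urlencode "page=$page"
  fi

  # -G appends the encoded pairs to the URL and sends a GET request.
  curl -sS -G https://api.anthropic.com/v1/environments \
    -H 'anthropic-version: 2026-10-21' \
    -H 'anthropic-beta: managed-agents-2026-04-01' \
    -H "Authorization: Bearer $ANTHROPIC_API_KEY" \
    "$@"
}

# Usage: list_environments 50 true
```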

### Headers

- `"anthropic-version": optional string`

  The version of the Claude API you want to use.

  Read more in the [versioning guide and version history](https://platform.claude.com/docs/en/api/versioning?sdk=http).

- `"anthropic-beta": optional array of AnthropicBeta`

  Optional header to specify the beta version(s) you want to use.

  - `string`

  - `"computer-use-2024-10-22"`

  - `"computer-use-2025-01-24"`

  - `"output-128k-2025-02-19"`

  - `"mcp-client-2025-04-04"`

  - `"mcp-client-2025-11-20"`

  - `"dev-full-thinking-2025-05-14"`

  - `"interleaved-thinking-2025-05-14"`

  - `"code-execution-2025-05-22"`

  - `"context-1m-2025-08-07"`

  - `"context-management-2025-06-27"`

  - `"model-context-window-exceeded-2025-08-26"`

  - `"fast-mode-2026-02-01"`

  - `"output-300k-2026-03-24"`

  - `"user-profiles-2026-03-24"`

  - `"user-profiles-2026-08-18"`

  - `"user-profiles-2026-09-04"`

  - `"advisor-tool-2026-03-01"`

  - `"managed-agents-2026-04-01"`

  - `"dreaming-2026-04-21"`

  - `"thinking-token-count-2026-05-13"`

  - `"server-side-fallback-2026-06-01"`

  - `"server-side-fallback-2026-07-01"`

  - `"fallback-credit-2026-06-01"`

  - `"fallback-credit-2026-07-01"`

  - `"agent-memory-2026-07-22"`

  - `"mid-conversation-tool-changes-2026-07-01"`

  - `"compact-2026-01-12"`

  - `"computer-use-2025-11-24"`

  - `"mcp-tunnels-2026-06-22"`

  - `"structured-outputs-2025-11-13"`

  - `"task-budgets-2026-03-13"`

  - `"thinking-display-updates-2026-08-18"`

  - `"mid-conversation-output-config-2026-07-01"`

  - `"thinking-binding-controls-2026-08-01"`

  - `"mid-conversation-system-clear-at-2026-08-21"`

  - `"compact-2026-09-04"`

  - `"inline-tools-2026-09-15"`

  - `"mcp-client-2026-09-15"`

  - `"ce-plugins-2026-09-01"`

  - `"spend-limit-reads-2026-09-26"`

  - `"telemetry-destinations-2026-08-11"`

  - `"webhooks-2026-10-07"`

  - `"admin-user-sign-out-2026-10-08"`

  - `"message-threads-2026-08-12"`

  - `"analytics-usage-cost-2026-08-24"`

  - `"experimental-claude-tag-2026-10-21"`

  - `"admin-ip-allowlist-2026-10-22"`

  - `"ce-claude-code-managed-settings-2026-10-06"`

  - `"ce-connectors-2026-09-16"`

  - `"ce-project-tags-2026-10-09"`

  - `"efs-2026-10-01"`

  - `"google-managed-data-controls-2026-09-01"`

  - `"mcp-client-2026-11-21"`

  - `"platform-efs-attestation-2026-11-05"`

  - `"resumption-2026-10-08"`

  - `"thinking-display-titles-2026-12-01"`

  - `"user-profiles-billing-2026-10-01"`

- `"anthropic-workspace-id": optional string`

  Optional header to select the Workspace for this request. The value is a Workspace ID (for example, `wrkspc_011CZkZaBF1tNoB5wlCeusgy`).

  This header is needed only for credentials that can act on more than one Workspace. A credential that belongs to a specific Workspace may omit it; if the header is sent, it must match that Workspace.

### Returns

- `data: array of BetaEnvironment`

  List of environments.

  - `type: "environment"`

    The type of object (always `environment`)

    default: environment

  - `id: string`

    Environment identifier (e.g., `env_...`)

  - `archived_at: string or null`

    RFC 3339 timestamp when the environment was archived, or `null` if it is not archived

  - `config: BetaCloudConfig or BetaSelfHostedConfig`

    Environment configuration (either Anthropic Cloud or self-hosted)

    - `BetaCloudConfig object`

      `cloud` environment configuration.

      - `type: "cloud"`

        Environment type

      - `networking: BetaUnrestrictedNetwork or BetaLimitedNetwork`

        Network configuration policy.

        - `BetaUnrestrictedNetwork object`

          Unrestricted network access.

          - `type: "unrestricted"`

            Network policy type

        - `BetaLimitedNetwork object`

          Limited network access.

          - `type: "limited"`

            Network policy type

          - `allow_mcp_servers: boolean`

            Permits outbound access to MCP server endpoints configured on the agent, beyond those listed in the `allowed_hosts` array.

          - `allow_package_managers: boolean`

            Permits outbound access to public package registries (PyPI, npm, etc.) beyond those listed in the `allowed_hosts` array.

          - `allowed_hosts: array of string`

            Specifies domains the container can reach.

      - `packages: BetaPackages`

        Package manager configuration.

        - `type: optional "packages"`

          Package configuration type

          default: packages

        - `apt: array of string`

          Ubuntu/Debian packages to install

        - `cargo: array of string`

          Rust packages to install

        - `gem: array of string`

          Ruby packages to install

        - `go: array of string`

          Go packages to install

        - `npm: array of string`

          Node.js packages to install

        - `pip: array of string`

          Python packages to install

    - `BetaSelfHostedConfig object`

      Configuration for self-hosted environments.

      - `type: "self_hosted"`

        Environment type

  - `created_at: string`

    RFC 3339 timestamp when the environment was created

  - `description: string or null`

    User-provided description for the environment; `null` when unset

  - `metadata: map[string]`

    User-provided metadata key-value pairs

  - `name: string`

    Human-readable name for the environment

  - `updated_at: string`

    RFC 3339 timestamp when the environment was last updated

  - `scope: optional "organization" or "account"`

    The visibility scope for this environment. `organization` means visible to all accounts. `account` means visible only to the owning account.

    - `"organization"`

    - `"account"`

- `next_page: string or null`

  Token for fetching the next page of results. Pass this value as the `page` parameter in the next request. If `null`, there are no more results.
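
Fetching every environment means repeating the request until `next_page` is `null`. The loop below is a minimal sketch: `list_all_environments` and the page size of 100 are illustrative choices, and it extracts the cursor with `sed`, assuming no `metadata` entry uses the key `next_page`.

```bash
# Hypothetical helper: prints the response body of every page in order.
list_all_environments() {
  local page=''
  local body

  while :; do
    # Pass the cursor on every request after the first.
    if [ -n "$page" ]; then
      set -- --data-urlencode "page=$page"
    else
      set --
    fi

    # -f makes curl fail on HTTP errors so the loop stops early.
    body=$(curl -fsS -G https://api.anthropic.com/v1/environments \
      -H 'anthropic-version: 2026-10-21' \
      -H 'anthropic-beta: managed-agents-2026-04-01' \
      -H "Authorization: Bearer $ANTHROPIC_API_KEY" \
      --data-urlencode 'limit=100' "$@") || return 1
    printf '%s\n' "$body"

    # Assumption: "next_page" appears only at the top level.
    # A null value does not match the quoted pattern, so page becomes empty.
    page=$(printf '%s\n' "$body" | sed -n 's/.*"next_page"[[:space:]]*:[[:space:]]*"\([^"]*\)".*/\1/p')
    [ -n "$page" ] || break
  done
}

# Usage: list_all_environments > environments.txt
```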

### Errors

Any method can also return the general [HTTP errors](https://platform.claude.com/docs/en/api/errors?sdk=http).

Each code below is the value of `error.details.error_code` in the response body.

- `claude_code_key_creator_not_member` (HTTP status 400)

  The API key belongs to the Claude Code workspace, and the user who created it is no longer a member of the organization or of that workspace.

- `organization_on_hold` (HTTP status 400)

  Anthropic has disabled the organization for trust and safety reasons. An organization disabled for any other reason, such as billing, does not get this code. `appeal_url`, when present, is where the organization can appeal.

### Example

```bash
curl https://api.anthropic.com/v1/environments \
    -H 'anthropic-version: 2026-10-21' \
    -H 'anthropic-beta: managed-agents-2026-04-01' \
    -H "Authorization: Bearer $ANTHROPIC_API_KEY"
```

#### Response (200)

```json
{
  "data": [
    {
      "id": "env_011CZkZ9X2dpNyB7HsEFoRfW",
      "archived_at": null,
      "config": {
        "networking": {
          "allow_mcp_servers": false,
          "allow_package_managers": true,
          "allowed_hosts": [
            "api.example.com"
          ],
          "type": "limited"
        },
        "packages": {
          "apt": [],
          "cargo": [],
          "gem": [],
          "go": [],
          "npm": [],
          "pip": [
            "pandas",
            "numpy"
          ],
          "type": "packages"
        },
        "type": "cloud"
      },
      "created_at": "2026-03-15T10:00:00Z",
      "description": "Python environment with data-analysis packages.",
      "metadata": {},
      "name": "python-data-analysis",
      "type": "environment",
      "updated_at": "2026-03-15T10:00:00Z",
      "scope": "organization"
    }
  ],
  "next_page": "page_MjAyNS0wNS0xNFQwMDowMDowMFo="
}
```

### Example (Claude Platform on AWS)

```bash
curl "https://aws-external-anthropic.$AWS_REGION.api.aws/v1/environments" \
    -H 'anthropic-version: 2026-10-21' \
    -H 'anthropic-beta: managed-agents-2026-04-01' \
    --aws-sigv4 "aws:amz:$AWS_REGION:aws-external-anthropic" \
    --user "$AWS_ACCESS_KEY_ID:$AWS_SECRET_ACCESS_KEY" \
    -H "x-amz-security-token: $AWS_SESSION_TOKEN" \
    -H "anthropic-workspace-id: $ANTHROPIC_AWS_WORKSPACE_ID"
```

### Example (Google Cloud, Anthropic managed)

```bash
curl "https://claude.googleapis.com/v1/projects/$ANTHROPIC_GOOGLE_CLOUD_PROJECT/locations/global/workspaces/$ANTHROPIC_GOOGLE_CLOUD_WORKSPACE_ID/invoke/v1/environments" \
    -H 'anthropic-version: 2026-10-21' \
    -H 'anthropic-beta: managed-agents-2026-04-01' \
    -H "Authorization: Bearer $(gcloud auth application-default print-access-token)"
```

## Get Environment

**GET** `/v1/environments/{environment_id}`

Retrieve a specific environment by ID.

### Path parameters

- `environment_id: string`

  Identifier of the environment to retrieve (e.g., `env_...`)
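
The value for this path parameter is the `id` field of a `BetaEnvironment`, such as the one returned when an environment is created. A minimal sketch for capturing it into `ENVIRONMENT_ID`; `extract_environment_id` and the file name are hypothetical, and it assumes the ID starts with `env_`.

```bash
# Hypothetical helper: reads a BetaEnvironment JSON object on stdin
# and prints the first "id" value. Assumption: IDs start with "env_".
extract_environment_id() {
  grep -Eo '"id"[[:space:]]*:[[:space:]]*"env_[^"]*"' | head -n 1 | cut -d '"' -f 4
}

# Usage: ENVIRONMENT_ID=$(extract_environment_id < create-response.json)
```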

### Headers

- `"anthropic-version": optional string`

  The version of the Claude API you want to use.

  Read more in the [versioning guide and version history](https://platform.claude.com/docs/en/api/versioning?sdk=http).

- `"anthropic-beta": optional array of AnthropicBeta`

  Optional header to specify the beta version(s) you want to use.

  - `string`

  - `"computer-use-2024-10-22"`

  - `"computer-use-2025-01-24"`

  - `"output-128k-2025-02-19"`

  - `"mcp-client-2025-04-04"`

  - `"mcp-client-2025-11-20"`

  - `"dev-full-thinking-2025-05-14"`

  - `"interleaved-thinking-2025-05-14"`

  - `"code-execution-2025-05-22"`

  - `"context-1m-2025-08-07"`

  - `"context-management-2025-06-27"`

  - `"model-context-window-exceeded-2025-08-26"`

  - `"fast-mode-2026-02-01"`

  - `"output-300k-2026-03-24"`

  - `"user-profiles-2026-03-24"`

  - `"user-profiles-2026-08-18"`

  - `"user-profiles-2026-09-04"`

  - `"advisor-tool-2026-03-01"`

  - `"managed-agents-2026-04-01"`

  - `"dreaming-2026-04-21"`

  - `"thinking-token-count-2026-05-13"`

  - `"server-side-fallback-2026-06-01"`

  - `"server-side-fallback-2026-07-01"`

  - `"fallback-credit-2026-06-01"`

  - `"fallback-credit-2026-07-01"`

  - `"agent-memory-2026-07-22"`

  - `"mid-conversation-tool-changes-2026-07-01"`

  - `"compact-2026-01-12"`

  - `"computer-use-2025-11-24"`

  - `"mcp-tunnels-2026-06-22"`

  - `"structured-outputs-2025-11-13"`

  - `"task-budgets-2026-03-13"`

  - `"thinking-display-updates-2026-08-18"`

  - `"mid-conversation-output-config-2026-07-01"`

  - `"thinking-binding-controls-2026-08-01"`

  - `"mid-conversation-system-clear-at-2026-08-21"`

  - `"compact-2026-09-04"`

  - `"inline-tools-2026-09-15"`

  - `"mcp-client-2026-09-15"`

  - `"ce-plugins-2026-09-01"`

  - `"spend-limit-reads-2026-09-26"`

  - `"telemetry-destinations-2026-08-11"`

  - `"webhooks-2026-10-07"`

  - `"admin-user-sign-out-2026-10-08"`

  - `"message-threads-2026-08-12"`

  - `"analytics-usage-cost-2026-08-24"`

  - `"experimental-claude-tag-2026-10-21"`

  - `"admin-ip-allowlist-2026-10-22"`

  - `"ce-claude-code-managed-settings-2026-10-06"`

  - `"ce-connectors-2026-09-16"`

  - `"ce-project-tags-2026-10-09"`

  - `"efs-2026-10-01"`

  - `"google-managed-data-controls-2026-09-01"`

  - `"mcp-client-2026-11-21"`

  - `"platform-efs-attestation-2026-11-05"`

  - `"resumption-2026-10-08"`

  - `"thinking-display-titles-2026-12-01"`

  - `"user-profiles-billing-2026-10-01"`

- `"anthropic-workspace-id": optional string`

  Optional header to select the Workspace for this request. The value is a Workspace ID (for example, `wrkspc_011CZkZaBF1tNoB5wlCeusgy`).

  This header is needed only for credentials that can act on more than one Workspace. A credential that belongs to a specific Workspace may omit it; if the header is sent, it must match that Workspace.

### Returns

- `BetaEnvironment object`

  Unified Environment resource for both cloud and self-hosted environments.

  - `type: "environment"`

    The type of object (always `environment`)

    default: environment

  - `id: string`

    Environment identifier (e.g., `env_...`)

  - `archived_at: string or null`

    RFC 3339 timestamp when the environment was archived, or `null` if it is not archived

  - `config: BetaCloudConfig or BetaSelfHostedConfig`

    Environment configuration (either Anthropic Cloud or self-hosted)

    - `BetaCloudConfig object`

      `cloud` environment configuration.

      - `type: "cloud"`

        Environment type

      - `networking: BetaUnrestrictedNetwork or BetaLimitedNetwork`

        Network configuration policy.

        - `BetaUnrestrictedNetwork object`

          Unrestricted network access.

          - `type: "unrestricted"`

            Network policy type

        - `BetaLimitedNetwork object`

          Limited network access.

          - `type: "limited"`

            Network policy type

          - `allow_mcp_servers: boolean`

            Permits outbound access to MCP server endpoints configured on the agent, beyond those listed in the `allowed_hosts` array.

          - `allow_package_managers: boolean`

            Permits outbound access to public package registries (PyPI, npm, etc.) beyond those listed in the `allowed_hosts` array.

          - `allowed_hosts: array of string`

            Specifies domains the container can reach.

      - `packages: BetaPackages`

        Package manager configuration.

        - `type: optional "packages"`

          Package configuration type

          default: packages

        - `apt: array of string`

          Ubuntu/Debian packages to install

        - `cargo: array of string`

          Rust packages to install

        - `gem: array of string`

          Ruby packages to install

        - `go: array of string`

          Go packages to install

        - `npm: array of string`

          Node.js packages to install

        - `pip: array of string`

          Python packages to install

    - `BetaSelfHostedConfig object`

      Configuration for self-hosted environments.

      - `type: "self_hosted"`

        Environment type

  - `created_at: string`

    RFC 3339 timestamp when the environment was created

  - `description: string or null`

    User-provided description for the environment; `null` when unset

  - `metadata: map[string]`

    User-provided metadata key-value pairs

  - `name: string`

    Human-readable name for the environment

  - `updated_at: string`

    RFC 3339 timestamp when the environment was last updated

  - `scope: optional "organization" or "account"`

    The visibility scope for this environment. `organization` means visible to all accounts. `account` means visible only to the owning account.

    - `"organization"`

    - `"account"`
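
The `archived_at` field shows whether an environment is archived: it holds a timestamp string if so and `null` otherwise. A minimal sketch of that check; `environment_status` and its `archived`/`active` labels are hypothetical, and it assumes no `metadata` entry uses the key `archived_at`.

```bash
# Hypothetical helper. Argument: environment ID.
environment_status() {
  local body
  # -f makes curl fail on HTTP errors instead of returning an error body.
  body=$(curl -fsS "https://api.anthropic.com/v1/environments/$1" \
    -H 'anthropic-version: 2026-10-21' \
    -H 'anthropic-beta: managed-agents-2026-04-01' \
    -H "Authorization: Bearer $ANTHROPIC_API_KEY") || return 1

  # Assumption: "archived_at" appears only at the top level.
  # An opening quote after the colon means a timestamp rather than null.
  if printf '%s\n' "$body" | grep -Eq '"archived_at"[[:space:]]*:[[:space:]]*"'; then
    echo 'archived'
  else
    echo 'active'
  fi
}

# Usage: environment_status "$ENVIRONMENT_ID"
```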

### Errors

Any method can also return the general [HTTP errors](https://platform.claude.com/docs/en/api/errors?sdk=http).

Each code below is the value of `error.details.error_code` in the response body.

- `claude_code_key_creator_not_member` (HTTP status 400)

  The API key belongs to the Claude Code workspace, and the user who created it is no longer a member of the organization or of that workspace.

- `organization_on_hold` (HTTP status 400)

  Anthropic has disabled the organization for trust and safety reasons. An organization disabled for any other reason, such as billing, does not get this code. `appeal_url`, when present, is where the organization can appeal.
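
To surface `appeal_url`, a client needs both the status code and the error body. This minimal sketch captures both with curl's `-w` option; `get_environment` is a hypothetical name, and because the position of `appeal_url` in the body is not specified here, the sketch matches the key wherever it appears.

```bash
# Hypothetical helper. Argument: environment ID.
get_environment() {
  local response http_status body appeal

  # -w appends the HTTP status code on its own final line.
  response=$(curl -sS -w '\n%{http_code}' "https://api.anthropic.com/v1/environments/$1" \
    -H 'anthropic-version: 2026-10-21' \
    -H 'anthropic-beta: managed-agents-2026-04-01' \
    -H "Authorization: Bearer $ANTHROPIC_API_KEY") || return 1
  http_status=$(printf '%s\n' "$response" | tail -n 1)
  body=$(printf '%s\n' "$response" | sed '$d')

  if [ "$http_status" = '200' ]; then
    printf '%s\n' "$body"
    return 0
  fi

  # Assumption: appeal_url can be found by key name anywhere in the body.
  appeal=$(printf '%s\n' "$body" | sed -n 's/.*"appeal_url"[[:space:]]*:[[:space:]]*"\([^"]*\)".*/\1/p')
  echo "HTTP $http_status${appeal:+, appeal at $appeal}" >&2
  return 1
}

# Usage: get_environment "$ENVIRONMENT_ID"
```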

### Example

```bash
curl "https://api.anthropic.com/v1/environments/$ENVIRONMENT_ID" \
    -H 'anthropic-version: 2026-10-21' \
    -H 'anthropic-beta: managed-agents-2026-04-01' \
    -H "Authorization: Bearer $ANTHROPIC_API_KEY"
```

#### Response (200)

```json
{
  "id": "env_011CZkZ9X2dpNyB7HsEFoRfW",
  "archived_at": null,
  "config": {
    "networking": {
      "allow_mcp_servers": false,
      "allow_package_managers": true,
      "allowed_hosts": [
        "api.example.com"
      ],
      "type": "limited"
    },
    "packages": {
      "apt": [],
      "cargo": [],
      "gem": [],
      "go": [],
      "npm": [],
      "pip": [
        "pandas",
        "numpy"
      ],
      "type": "packages"
    },
    "type": "cloud"
  },
  "created_at": "2026-03-15T10:00:00Z",
  "description": "Python environment with data-analysis packages.",
  "metadata": {},
  "name": "python-data-analysis",
  "type": "environment",
  "updated_at": "2026-03-15T10:00:00Z",
  "scope": "organization"
}
```

### Example (Claude Platform on AWS)

```bash
curl "https://aws-external-anthropic.$AWS_REGION.api.aws/v1/environments/$ENVIRONMENT_ID" \
    -H 'anthropic-version: 2026-10-21' \
    -H 'anthropic-beta: managed-agents-2026-04-01' \
    --aws-sigv4 "aws:amz:$AWS_REGION:aws-external-anthropic" \
    --user "$AWS_ACCESS_KEY_ID:$AWS_SECRET_ACCESS_KEY" \
    -H "x-amz-security-token: $AWS_SESSION_TOKEN" \
    -H "anthropic-workspace-id: $ANTHROPIC_AWS_WORKSPACE_ID"
```

### Example (Google Cloud, Anthropic managed)

```bash
curl "https://claude.googleapis.com/v1/projects/$ANTHROPIC_GOOGLE_CLOUD_PROJECT/locations/global/workspaces/$ANTHROPIC_GOOGLE_CLOUD_WORKSPACE_ID/invoke/v1/environments/$ENVIRONMENT_ID" \
    -H 'anthropic-version: 2026-10-21' \
    -H 'anthropic-beta: managed-agents-2026-04-01' \
    -H "Authorization: Bearer $(gcloud auth application-default print-access-token)"
```

## Update Environment

**POST** `/v1/environments/{environment_id}`

Update an existing environment's configuration.

### Path parameters

- `environment_id: string`

  Identifier of the environment to update (e.g., `env_...`)
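
The `config` parameters described under Create Environment keep their existing values when omitted on update, so a request can carry only the fields that change. A minimal sketch, assuming the update body accepts `config` in the same shape as the create body; `enable_mcp_access` is a hypothetical name.

```bash
# Hypothetical helper. Argument: environment ID.
# Assumption: the update body uses the same config shape as the create body.
# allowed_hosts, allow_package_managers, and packages are omitted on purpose
# so that their existing values are preserved.
enable_mcp_access() {
  curl -sS "https://api.anthropic.com/v1/environments/$1" \
    -H 'Content-Type: application/json' \
    -H 'anthropic-version: 2026-10-21' \
    -H 'anthropic-beta: managed-agents-2026-04-01' \
    -H "Authorization: Bearer $ANTHROPIC_API_KEY" \
    -d '{
          "config": {
            "type": "cloud",
            "networking": {
              "type": "limited",
              "allow_mcp_servers": true
            }
          }
        }'
}

# Usage: enable_mcp_access "$ENVIRONMENT_ID"
```

Passing `-d` makes curl send a POST request, which matches this endpoint's method.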

### Headers

- `"anthropic-version": optional string`

  The version of the Claude API you want to use.

  Read more in the [versioning guide and version history](https://platform.claude.com/docs/en/api/versioning?sdk=http).

- `"anthropic-beta": optional array of AnthropicBeta`

  Optional header to specify the beta version(s) you want to use.

  - `string`

  - `"computer-use-2024-10-22"`

  - `"computer-use-2025-01-24"`

  - `"output-128k-2025-02-19"`

  - `"mcp-client-2025-04-04"`

  - `"mcp-client-2025-11-20"`

  - `"dev-full-thinking-2025-05-14"`

  - `"interleaved-thinking-2025-05-14"`

  - `"code-execution-2025-05-22"`

  - `"context-1m-2025-08-07"`

  - `"context-management-2025-06-27"`

  - `"model-context-window-exceeded-2025-08-26"`

  - `"fast-mode-2026-02-01"`

  - `"output-300k-2026-03-24"`

  - `"user-profiles-2026-03-24"`

  - `"user-profiles-2026-08-18"`

  - `"user-profiles-2026-09-04"`

  - `"advisor-tool-2026-03-01"`

  - `"managed-agents-2026-04-01"`

  - `"dreaming-2026-04-21"`

  - `"thinking-token-count-2026-05-13"`

  - `"server-side-fallback-2026-06-01"`

  - `"server-side-fallback-2026-07-01"`

  - `"fallback-credit-2026-06-01"`

  - `"fallback-credit-2026-07-01"`

  - `"agent-memory-2026-07-22"`

  - `"mid-conversation-tool-changes-2026-07-01"`

  - `"compact-2026-01-12"`

  - `"computer-use-2025-11-24"`

  - `"mcp-tunnels-2026-06-22"`

  - `"structured-outputs-2025-11-13"`

  - `"task-budgets-2026-03-13"`

  - `"thinking-display-updates-2026-08-18"`

  - `"mid-conversation-output-config-2026-07-01"`

  - `"thinking-binding-controls-2026-08-01"`

  - `"mid-conversation-system-clear-at-2026-08-21"`

  - `"compact-2026-09-04"`

  - `"inline-tools-2026-09-15"`

  - `"mcp-client-2026-09-15"`

  - `"ce-plugins-2026-09-01"`

  - `"spend-limit-reads-2026-09-26"`

  - `"telemetry-destinations-2026-08-11"`

  - `"webhooks-2026-10-07"`

  - `"admin-user-sign-out-2026-10-08"`

  - `"message-threads-2026-08-12"`

  - `"analytics-usage-cost-2026-08-24"`

  - `"experimental-claude-tag-2026-10-21"`

  - `"admin-ip-allowlist-2026-10-22"`

  - `"ce-claude-code-managed-settings-2026-10-06"`

  - `"ce-connectors-2026-09-16"`

  - `"ce-project-tags-2026-10-09"`

  - `"efs-2026-10-01"`

  - `"google-managed-data-controls-2026-09-01"`

  - `"mcp-client-2026-11-21"`

  - `"platform-efs-attestation-2026-11-05"`

  - `"resumption-2026-10-08"`

  - `"thinking-display-titles-2026-12-01"`

  - `"user-profiles-billing-2026-10-01"`

- `"anthropic-workspace-id": optional string`

  Optional header to select the Workspace for this request. The value is a Workspace ID (for example, `wrkspc_011CZkZaBF1tNoB5wlCeusgy`).

  Only needed for credentials that can act on more than one Workspace. A credential that belongs to a specific Workspace may omit it; if sent, it must match that Workspace.
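
A minimal sketch of assembling these headers, sending `anthropic-workspace-id` only when a Workspace ID is configured. The `env_api` helper and the `ANTHROPIC_WORKSPACE_ID` variable are hypothetical names chosen for illustration; the version and beta values match the curl examples on this page.

```bash
# Hypothetical helper. Usage: env_api METHOD PATH [extra curl arguments...]
env_api() {
  method=$1
  api_path=$2
  shift 2
  # ANTHROPIC_WORKSPACE_ID is an assumed variable name. Prepend the header
  # only when it is set, since Workspace-scoped credentials may omit it.
  if [ -n "${ANTHROPIC_WORKSPACE_ID:-}" ]; then
    set -- -H "anthropic-workspace-id: $ANTHROPIC_WORKSPACE_ID" "$@"
  fi
  curl -sS -X "$method" "https://api.anthropic.com$api_path" \
      -H 'anthropic-version: 2026-10-21' \
      -H 'anthropic-beta: managed-agents-2026-04-01' \
      -H "Authorization: Bearer $ANTHROPIC_API_KEY" \
      "$@"
}
```

Leaving the variable unset for a Workspace-scoped credential avoids sending an ID that does not match that Workspace.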

### Body parameters

- `config: optional BetaCloudConfigParams or BetaSelfHostedConfigParams or null`

  Updated environment configuration

  - `BetaCloudConfigParams object`

    Request params for `cloud` environment configuration.

    Fields default to `null`; on update, omitted fields preserve the existing value.

    - `type: "cloud"`

      Environment type

    - `networking: optional BetaUnrestrictedNetwork or BetaLimitedNetworkParams or null`

      Network configuration policy. Omit on update to preserve the existing value.

      - `BetaUnrestrictedNetwork object`

        Unrestricted network access.

        - `type: "unrestricted"`

          Network policy type

      - `BetaLimitedNetworkParams object`

        Limited network request params.

        Fields default to `null`; on update, omitted fields preserve the existing value.

        - `type: "limited"`

          Network policy type

        - `allow_mcp_servers: optional boolean or null`

          Permits outbound access to MCP server endpoints configured on the agent, beyond those listed in the `allowed_hosts` array. Defaults to `false`.

        - `allow_package_managers: optional boolean or null`

          Permits outbound access to public package registries (PyPI, npm, etc.) beyond those listed in the `allowed_hosts` array. Defaults to `false` on creation. Must be `true` when `packages` are specified.

        - `allowed_hosts: optional array of string or null`

          Specifies domains the container can reach.

    - `packages: optional BetaPackagesParams or null`

      Package manager configuration. Under `limited` networking, requires `networking.allow_package_managers` to be `true`. Omit on update to preserve the existing value.

      - `type: optional "packages"`

        Package configuration type

        default: packages

      - `apt: optional array of string or null`

        Ubuntu/Debian packages to install

      - `cargo: optional array of string or null`

        Rust packages to install

      - `gem: optional array of string or null`

        Ruby packages to install

      - `go: optional array of string or null`

        Go packages to install

      - `npm: optional array of string or null`

        Node.js packages to install

      - `pip: optional array of string or null`

        Python packages to install

  - `BetaSelfHostedConfigParams object`

    Request params for `self_hosted` environment configuration.

    - `type: "self_hosted"`

      Environment type

- `description: optional string or null`

  Updated description of the environment. Omit it to preserve the existing value, or set it to `null` to clear it. An empty string is stored as an empty string.

  maxLength: 1024

- `metadata: optional map[string]`

  User-provided metadata key-value pairs. Set a value to `null` or an empty string to delete that key.

- `name: optional string or null`

  Updated name for the environment

  minLength: 1, maxLength: 256

- `scope: optional "organization" or "account" or null`

  The visibility scope for this environment. `organization` makes the environment visible to all accounts. `account` restricts visibility to the owning account only.

  - `"organization"`

  - `"account"`
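
A minimal sketch of a `config` update for a `cloud` environment that combines `limited` networking with pip packages. The `update_cloud_config` function name is hypothetical, and the host and package names are illustrative values borrowed from the sample responses on this page.

```bash
# Hypothetical helper. Usage: update_cloud_config ENVIRONMENT_ID
# Assumes the target environment already has config.type "cloud".
update_cloud_config() {
  # allow_package_managers must be true because packages are specified under
  # limited networking. allow_mcp_servers is omitted to keep its current value.
  curl -sS "https://api.anthropic.com/v1/environments/$1" \
      -H 'Content-Type: application/json' \
      -H 'anthropic-version: 2026-10-21' \
      -H 'anthropic-beta: managed-agents-2026-04-01' \
      -H "Authorization: Bearer $ANTHROPIC_API_KEY" \
      -d '{
            "config": {
              "type": "cloud",
              "networking": {
                "type": "limited",
                "allow_package_managers": true,
                "allowed_hosts": ["api.example.com"]
              },
              "packages": {
                "pip": ["pandas", "numpy"]
              }
            }
          }'
}
```

Call it as `update_cloud_config "$ENVIRONMENT_ID"`. The request sends only `pip`, so check the returned `packages` object to confirm how the other package lists were treated.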

### Returns

- `BetaEnvironment object`

  Unified Environment resource for both cloud and self-hosted environments.

  - `type: "environment"`

    The type of object (always `environment`)

    default: environment

  - `id: string`

    Environment identifier (e.g., `env_...`)

  - `archived_at: string or null`

    RFC 3339 timestamp of when the environment was archived, or `null` if not archived

  - `config: BetaCloudConfig or BetaSelfHostedConfig`

    Environment configuration (either Anthropic Cloud or self-hosted)

    - `BetaCloudConfig object`

      `cloud` environment configuration.

      - `type: "cloud"`

        Environment type

      - `networking: BetaUnrestrictedNetwork or BetaLimitedNetwork`

        Network configuration policy.

        - `BetaUnrestrictedNetwork object`

          Unrestricted network access.

          - `type: "unrestricted"`

            Network policy type

        - `BetaLimitedNetwork object`

          Limited network access.

          - `type: "limited"`

            Network policy type

          - `allow_mcp_servers: boolean`

            Permits outbound access to MCP server endpoints configured on the agent, beyond those listed in the `allowed_hosts` array.

          - `allow_package_managers: boolean`

            Permits outbound access to public package registries (PyPI, npm, etc.) beyond those listed in the `allowed_hosts` array.

          - `allowed_hosts: array of string`

            Specifies domains the container can reach.

      - `packages: BetaPackages`

        Package manager configuration.

        - `type: optional "packages"`

          Package configuration type

          default: packages

        - `apt: array of string`

          Ubuntu/Debian packages to install

        - `cargo: array of string`

          Rust packages to install

        - `gem: array of string`

          Ruby packages to install

        - `go: array of string`

          Go packages to install

        - `npm: array of string`

          Node.js packages to install

        - `pip: array of string`

          Python packages to install

    - `BetaSelfHostedConfig object`

      Configuration for self-hosted environments.

      - `type: "self_hosted"`

        Environment type

  - `created_at: string`

    RFC 3339 timestamp of when the environment was created

  - `description: string or null`

    User-provided description for the environment; null when unset

  - `metadata: map[string]`

    User-provided metadata key-value pairs

  - `name: string`

    Human-readable name for the environment

  - `updated_at: string`

    RFC 3339 timestamp of when the environment was last updated

  - `scope: optional "organization" or "account"`

    The visibility scope for this environment. `organization` means visible to all accounts. `account` means visible only to the owning account.

    - `"organization"`

    - `"account"`

### Errors

Each code below is the value of `error.details.error_code` in the response body.

Any method can also return the general [HTTP errors](https://platform.claude.com/docs/en/api/errors?sdk=http).

- `claude_code_key_creator_not_member` (HTTP status 400)

  The API key belongs to the Claude Code workspace, and the user who created it is no longer a member of the organization or of that workspace.

- `environment_archived` (HTTP status 400)

  The environment is archived, so it cannot be updated.

- `invalid_config_type_change` (HTTP status 400)

  `config.type` differs from the environment's stored type, which cannot change after creation.

- `organization_on_hold` (HTTP status 400)

  Anthropic has disabled the organization for trust and safety reasons. An organization disabled for any other reason, such as billing, does not get this code. `appeal_url`, when present, is where the organization can appeal.

- `environment_update_disabled` (HTTP status 403)

  Anthropic has turned off updating environments for this organization. Existing environments still work as they are.
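
One possible way to branch on these codes from a script is sketched here. The `explain_update_error` function and its messages are hypothetical, and the `sed` extraction assumes `error_code` appears once in the body with its value on the same line; a real JSON parser is more robust.

```bash
# Hypothetical helper. Usage: explain_update_error RESPONSE_BODY
explain_update_error() {
  # Assumption: the body contains a single "error_code": "..." pair.
  code=$(printf '%s\n' "$1" | sed -n 's/.*"error_code" *: *"\([^"]*\)".*/\1/p')
  case "$code" in
    claude_code_key_creator_not_member) echo 'key creator is no longer a member' ;;
    environment_archived)               echo 'environment is archived' ;;
    invalid_config_type_change)         echo 'config.type cannot change' ;;
    organization_on_hold)               echo 'organization is on hold' ;;
    environment_update_disabled)        echo 'updates are disabled' ;;
    # No known code: fall back to the general HTTP error handling.
    *)                                  echo 'general HTTP error' ;;
  esac
}

# Abbreviated, illustrative body showing only the nested error_code field.
explain_update_error '{"error": {"details": {"error_code": "environment_archived"}}}'
# prints: environment is archived
```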

### Example

```bash
curl https://api.anthropic.com/v1/environments/$ENVIRONMENT_ID \
    -H 'Content-Type: application/json' \
    -H 'anthropic-version: 2026-10-21' \
    -H 'anthropic-beta: managed-agents-2026-04-01' \
    -H "Authorization: Bearer $ANTHROPIC_API_KEY" \
    -d '{
          "description": "Python environment with data-analysis packages."
        }'
```

#### Response (200)

```json
{
  "id": "env_011CZkZ9X2dpNyB7HsEFoRfW",
  "archived_at": null,
  "config": {
    "networking": {
      "allow_mcp_servers": false,
      "allow_package_managers": true,
      "allowed_hosts": [
        "api.example.com"
      ],
      "type": "limited"
    },
    "packages": {
      "apt": [],
      "cargo": [],
      "gem": [],
      "go": [],
      "npm": [],
      "pip": [
        "pandas",
        "numpy"
      ],
      "type": "packages"
    },
    "type": "cloud"
  },
  "created_at": "2026-03-15T10:00:00Z",
  "description": "Python environment with data-analysis packages.",
  "metadata": {},
  "name": "python-data-analysis",
  "type": "environment",
  "updated_at": "2026-03-15T10:00:00Z",
  "scope": "organization"
}
```
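
A minimal sketch of the `null` semantics for `description` and `metadata`: clearing the description, setting one metadata key, and deleting another. The `clear_environment_fields` function and the `team` and `legacy_owner` keys are hypothetical.

```bash
# Hypothetical helper. Usage: clear_environment_fields ENVIRONMENT_ID
clear_environment_fields() {
  # "description": null clears the description (an empty string would be stored as-is).
  # "team" and "legacy_owner" are illustrative keys; the null value deletes the latter.
  curl -sS "https://api.anthropic.com/v1/environments/$1" \
      -H 'Content-Type: application/json' \
      -H 'anthropic-version: 2026-10-21' \
      -H 'anthropic-beta: managed-agents-2026-04-01' \
      -H "Authorization: Bearer $ANTHROPIC_API_KEY" \
      -d '{
            "description": null,
            "metadata": {
              "team": "analytics",
              "legacy_owner": null
            }
          }'
}
```

The two fields treat an empty string differently: it is stored as-is for `description` but deletes the key in `metadata`.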

### Example (Claude Platform on AWS)

```bash
curl https://aws-external-anthropic.$AWS_REGION.api.aws/v1/environments/$ENVIRONMENT_ID \
    -H 'Content-Type: application/json' \
    -H 'anthropic-version: 2026-10-21' \
    -H 'anthropic-beta: managed-agents-2026-04-01' \
    --aws-sigv4 "aws:amz:$AWS_REGION:aws-external-anthropic" \
    --user "$AWS_ACCESS_KEY_ID:$AWS_SECRET_ACCESS_KEY" \
    -H "x-amz-security-token: $AWS_SESSION_TOKEN" \
    -H "anthropic-workspace-id: $ANTHROPIC_AWS_WORKSPACE_ID" \
    -d '{
          "description": "Python environment with data-analysis packages."
        }'
```

### Example (Google Cloud, Anthropic managed)

```bash
curl https://claude.googleapis.com/v1/projects/$ANTHROPIC_GOOGLE_CLOUD_PROJECT/locations/global/workspaces/$ANTHROPIC_GOOGLE_CLOUD_WORKSPACE_ID/invoke/v1/environments/$ENVIRONMENT_ID \
    -H 'Content-Type: application/json' \
    -H 'anthropic-version: 2026-10-21' \
    -H 'anthropic-beta: managed-agents-2026-04-01' \
    -H "Authorization: Bearer $(gcloud auth application-default print-access-token)" \
    -d '{
          "description": "Python environment with data-analysis packages."
        }'
```

## Delete Environment

**DELETE** `/v1/environments/{environment_id}`

Delete an environment by ID. Returns a confirmation of the deletion.

### Path parameters

- `environment_id: string`

  ID of the environment to delete.

### Headers

- `"anthropic-version": optional string`

  The version of the Claude API you want to use.

  Read more about [versioning and our version history](https://platform.claude.com/docs/en/api/versioning?sdk=http).

- `"anthropic-beta": optional array of AnthropicBeta`

  Optional header to specify the beta version(s) you want to use.

  - `string`

  - `"computer-use-2024-10-22"`

  - `"computer-use-2025-01-24"`

  - `"output-128k-2025-02-19"`

  - `"mcp-client-2025-04-04"`

  - `"mcp-client-2025-11-20"`

  - `"dev-full-thinking-2025-05-14"`

  - `"interleaved-thinking-2025-05-14"`

  - `"code-execution-2025-05-22"`

  - `"context-1m-2025-08-07"`

  - `"context-management-2025-06-27"`

  - `"model-context-window-exceeded-2025-08-26"`

  - `"fast-mode-2026-02-01"`

  - `"output-300k-2026-03-24"`

  - `"user-profiles-2026-03-24"`

  - `"user-profiles-2026-08-18"`

  - `"user-profiles-2026-09-04"`

  - `"advisor-tool-2026-03-01"`

  - `"managed-agents-2026-04-01"`

  - `"dreaming-2026-04-21"`

  - `"thinking-token-count-2026-05-13"`

  - `"server-side-fallback-2026-06-01"`

  - `"server-side-fallback-2026-07-01"`

  - `"fallback-credit-2026-06-01"`

  - `"fallback-credit-2026-07-01"`

  - `"agent-memory-2026-07-22"`

  - `"mid-conversation-tool-changes-2026-07-01"`

  - `"compact-2026-01-12"`

  - `"computer-use-2025-11-24"`

  - `"mcp-tunnels-2026-06-22"`

  - `"structured-outputs-2025-11-13"`

  - `"task-budgets-2026-03-13"`

  - `"thinking-display-updates-2026-08-18"`

  - `"mid-conversation-output-config-2026-07-01"`

  - `"thinking-binding-controls-2026-08-01"`

  - `"mid-conversation-system-clear-at-2026-08-21"`

  - `"compact-2026-09-04"`

  - `"inline-tools-2026-09-15"`

  - `"mcp-client-2026-09-15"`

  - `"ce-plugins-2026-09-01"`

  - `"spend-limit-reads-2026-09-26"`

  - `"telemetry-destinations-2026-08-11"`

  - `"webhooks-2026-10-07"`

  - `"admin-user-sign-out-2026-10-08"`

  - `"message-threads-2026-08-12"`

  - `"analytics-usage-cost-2026-08-24"`

  - `"experimental-claude-tag-2026-10-21"`

  - `"admin-ip-allowlist-2026-10-22"`

  - `"ce-claude-code-managed-settings-2026-10-06"`

  - `"ce-connectors-2026-09-16"`

  - `"ce-project-tags-2026-10-09"`

  - `"efs-2026-10-01"`

  - `"google-managed-data-controls-2026-09-01"`

  - `"mcp-client-2026-11-21"`

  - `"platform-efs-attestation-2026-11-05"`

  - `"resumption-2026-10-08"`

  - `"thinking-display-titles-2026-12-01"`

  - `"user-profiles-billing-2026-10-01"`

- `"anthropic-workspace-id": optional string`

  Optional header to select the Workspace for this request. The value is a Workspace ID (for example, `wrkspc_011CZkZaBF1tNoB5wlCeusgy`).

  Only needed for credentials that can act on more than one Workspace. A credential that belongs to a specific Workspace may omit it; if sent, it must match that Workspace.

### Returns

- `BetaEnvironmentDeleteResponse object`

  Response after deleting an environment.

  - `type: "environment_deleted"`

    The type of response

    default: environment_deleted

  - `environment_id: string`

    Environment identifier

  - `id: string`

    **Deprecated**: Use `environment_id` instead; `id` always has the same value.

    Environment identifier
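
A minimal sketch of confirming a deletion by checking `type` and reading `environment_id` rather than the deprecated `id`. The `delete_environment` function is hypothetical, and the `grep`/`sed` matching assumes each key and its value share a line.

```bash
# Hypothetical helper. Usage: delete_environment ENVIRONMENT_ID
# Prints the deleted environment's ID, or fails with the raw body on stderr.
delete_environment() {
  response=$(curl -sS -X DELETE "https://api.anthropic.com/v1/environments/$1" \
      -H 'anthropic-version: 2026-10-21' \
      -H 'anthropic-beta: managed-agents-2026-04-01' \
      -H "Authorization: Bearer $ANTHROPIC_API_KEY") || return 1
  # Anything other than a deletion confirmation is treated as a failure.
  if ! printf '%s\n' "$response" | grep -q '"type" *: *"environment_deleted"'; then
    printf '%s\n' "$response" >&2
    return 1
  fi
  # Read environment_id; the id field is deprecated.
  printf '%s\n' "$response" | sed -n 's/.*"environment_id" *: *"\([^"]*\)".*/\1/p'
}
```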

### Errors

Each code below is the value of `error.details.error_code` in the response body.

Any method can also return the general [HTTP errors](https://platform.claude.com/docs/en/api/errors?sdk=http).

- `claude_code_key_creator_not_member` (HTTP status 400)

  The API key belongs to the Claude Code workspace, and the user who created it is no longer a member of the organization or of that workspace.

- `organization_on_hold` (HTTP status 400)

  Anthropic has disabled the organization for trust and safety reasons. An organization disabled for any other reason, such as billing, does not get this code. `appeal_url`, when present, is where the organization can appeal.

### Example

```bash
curl https://api.anthropic.com/v1/environments/$ENVIRONMENT_ID \
    -X DELETE \
    -H 'anthropic-version: 2026-10-21' \
    -H 'anthropic-beta: managed-agents-2026-04-01' \
    -H "Authorization: Bearer $ANTHROPIC_API_KEY"
```

#### Response (200)

```json
{
  "id": "env_011CZkZ9X2dpNyB7HsEFoRfW",
  "environment_id": "env_011CZkZ9X2dpNyB7HsEFoRfW",
  "type": "environment_deleted"
}
```

### Example (Claude Platform on AWS)

```bash
curl https://aws-external-anthropic.$AWS_REGION.api.aws/v1/environments/$ENVIRONMENT_ID \
    -X DELETE \
    -H 'anthropic-version: 2026-10-21' \
    -H 'anthropic-beta: managed-agents-2026-04-01' \
    --aws-sigv4 "aws:amz:$AWS_REGION:aws-external-anthropic" \
    --user "$AWS_ACCESS_KEY_ID:$AWS_SECRET_ACCESS_KEY" \
    -H "x-amz-security-token: $AWS_SESSION_TOKEN" \
    -H "anthropic-workspace-id: $ANTHROPIC_AWS_WORKSPACE_ID"
```

### Example (Google Cloud, Anthropic managed)

```bash
curl https://claude.googleapis.com/v1/projects/$ANTHROPIC_GOOGLE_CLOUD_PROJECT/locations/global/workspaces/$ANTHROPIC_GOOGLE_CLOUD_WORKSPACE_ID/invoke/v1/environments/$ENVIRONMENT_ID \
    -X DELETE \
    -H 'anthropic-version: 2026-10-21' \
    -H 'anthropic-beta: managed-agents-2026-04-01' \
    -H "Authorization: Bearer $(gcloud auth application-default print-access-token)"
```

## Archive Environment

**POST** `/v1/environments/{environment_id}/archive`

Archive an environment by ID. Archived environments cannot be updated or used to create new sessions.

### Path parameters

- `environment_id: string`

  ID of the environment to archive.

### Headers

- `"anthropic-version": optional string`

  The version of the Claude API you want to use.

  Read more about [versioning and our version history](https://platform.claude.com/docs/en/api/versioning?sdk=http).

- `"anthropic-beta": optional array of AnthropicBeta`

  Optional header to specify the beta version(s) you want to use.

  - `string`

  - `"computer-use-2024-10-22"`

  - `"computer-use-2025-01-24"`

  - `"output-128k-2025-02-19"`

  - `"mcp-client-2025-04-04"`

  - `"mcp-client-2025-11-20"`

  - `"dev-full-thinking-2025-05-14"`

  - `"interleaved-thinking-2025-05-14"`

  - `"code-execution-2025-05-22"`

  - `"context-1m-2025-08-07"`

  - `"context-management-2025-06-27"`

  - `"model-context-window-exceeded-2025-08-26"`

  - `"fast-mode-2026-02-01"`

  - `"output-300k-2026-03-24"`

  - `"user-profiles-2026-03-24"`

  - `"user-profiles-2026-08-18"`

  - `"user-profiles-2026-09-04"`

  - `"advisor-tool-2026-03-01"`

  - `"managed-agents-2026-04-01"`

  - `"dreaming-2026-04-21"`

  - `"thinking-token-count-2026-05-13"`

  - `"server-side-fallback-2026-06-01"`

  - `"server-side-fallback-2026-07-01"`

  - `"fallback-credit-2026-06-01"`

  - `"fallback-credit-2026-07-01"`

  - `"agent-memory-2026-07-22"`

  - `"mid-conversation-tool-changes-2026-07-01"`

  - `"compact-2026-01-12"`

  - `"computer-use-2025-11-24"`

  - `"mcp-tunnels-2026-06-22"`

  - `"structured-outputs-2025-11-13"`

  - `"task-budgets-2026-03-13"`

  - `"thinking-display-updates-2026-08-18"`

  - `"mid-conversation-output-config-2026-07-01"`

  - `"thinking-binding-controls-2026-08-01"`

  - `"mid-conversation-system-clear-at-2026-08-21"`

  - `"compact-2026-09-04"`

  - `"inline-tools-2026-09-15"`

  - `"mcp-client-2026-09-15"`

  - `"ce-plugins-2026-09-01"`

  - `"spend-limit-reads-2026-09-26"`

  - `"telemetry-destinations-2026-08-11"`

  - `"webhooks-2026-10-07"`

  - `"admin-user-sign-out-2026-10-08"`

  - `"message-threads-2026-08-12"`

  - `"analytics-usage-cost-2026-08-24"`

  - `"experimental-claude-tag-2026-10-21"`

  - `"admin-ip-allowlist-2026-10-22"`

  - `"ce-claude-code-managed-settings-2026-10-06"`

  - `"ce-connectors-2026-09-16"`

  - `"ce-project-tags-2026-10-09"`

  - `"efs-2026-10-01"`

  - `"google-managed-data-controls-2026-09-01"`

  - `"mcp-client-2026-11-21"`

  - `"platform-efs-attestation-2026-11-05"`

  - `"resumption-2026-10-08"`

  - `"thinking-display-titles-2026-12-01"`

  - `"user-profiles-billing-2026-10-01"`

- `"anthropic-workspace-id": optional string`

  Optional header to select the Workspace for this request. The value is a Workspace ID (for example, `wrkspc_011CZkZaBF1tNoB5wlCeusgy`).

  Only needed for credentials that can act on more than one Workspace. A credential that belongs to a specific Workspace may omit it; if sent, it must match that Workspace.

### Returns

- `BetaEnvironment object`

  Unified Environment resource for both cloud and self-hosted environments.

  - `type: "environment"`

    The type of object (always `environment`)

    default: environment

  - `id: string`

    Environment identifier (e.g., `env_...`)

  - `archived_at: string or null`

    RFC 3339 timestamp of when the environment was archived, or `null` if not archived

  - `config: BetaCloudConfig or BetaSelfHostedConfig`

    Environment configuration (either Anthropic Cloud or self-hosted)

    - `BetaCloudConfig object`

      `cloud` environment configuration.

      - `type: "cloud"`

        Environment type

      - `networking: BetaUnrestrictedNetwork or BetaLimitedNetwork`

        Network configuration policy.

        - `BetaUnrestrictedNetwork object`

          Unrestricted network access.

          - `type: "unrestricted"`

            Network policy type

        - `BetaLimitedNetwork object`

          Limited network access.

          - `type: "limited"`

            Network policy type

          - `allow_mcp_servers: boolean`

            Permits outbound access to MCP server endpoints configured on the agent, beyond those listed in the `allowed_hosts` array.

          - `allow_package_managers: boolean`

            Permits outbound access to public package registries (PyPI, npm, etc.) beyond those listed in the `allowed_hosts` array.

          - `allowed_hosts: array of string`

            Specifies domains the container can reach.

      - `packages: BetaPackages`

        Package manager configuration.

        - `type: optional "packages"`

          Package configuration type

          default: packages

        - `apt: array of string`

          Ubuntu/Debian packages to install

        - `cargo: array of string`

          Rust packages to install

        - `gem: array of string`

          Ruby packages to install

        - `go: array of string`

          Go packages to install

        - `npm: array of string`

          Node.js packages to install

        - `pip: array of string`

          Python packages to install

    - `BetaSelfHostedConfig object`

      Configuration for self-hosted environments.

      - `type: "self_hosted"`

        Environment type

  - `created_at: string`

    RFC 3339 timestamp of when the environment was created

  - `description: string or null`

    User-provided description for the environment; null when unset

  - `metadata: map[string]`

    User-provided metadata key-value pairs

  - `name: string`

    Human-readable name for the environment

  - `updated_at: string`

    RFC 3339 timestamp of when the environment was last updated

  - `scope: optional "organization" or "account"`

    The visibility scope for this environment. `organization` means visible to all accounts. `account` means visible only to the owning account.

    - `"organization"`

    - `"account"`

### Errors

Each code below is the value of `error.details.error_code` in the response body.

Any method can also return the general [HTTP errors](https://platform.claude.com/docs/en/api/errors?sdk=http).

- `claude_code_key_creator_not_member` (HTTP status 400)

  The API key belongs to the Claude Code workspace, and the user who created it is no longer a member of the organization or of that workspace.

- `organization_on_hold` (HTTP status 400)

  Anthropic has disabled the organization for trust and safety reasons. An organization disabled for any other reason, such as billing, does not get this code. `appeal_url`, when present, is where the organization can appeal.

### Example

```bash
curl https://api.anthropic.com/v1/environments/$ENVIRONMENT_ID/archive \
    -X POST \
    -H 'Content-Length: 0' \
    -H 'anthropic-version: 2026-10-21' \
    -H 'anthropic-beta: managed-agents-2026-04-01' \
    -H "Authorization: Bearer $ANTHROPIC_API_KEY"
```

#### Response (200)

```json
{
  "id": "env_011CZkZ9X2dpNyB7HsEFoRfW",
  "archived_at": null,
  "config": {
    "networking": {
      "allow_mcp_servers": false,
      "allow_package_managers": true,
      "allowed_hosts": [
        "api.example.com"
      ],
      "type": "limited"
    },
    "packages": {
      "apt": [],
      "cargo": [],
      "gem": [],
      "go": [],
      "npm": [],
      "pip": [
        "pandas",
        "numpy"
      ],
      "type": "packages"
    },
    "type": "cloud"
  },
  "created_at": "2026-03-15T10:00:00Z",
  "description": "Python environment with data-analysis packages.",
  "metadata": {},
  "name": "python-data-analysis",
  "type": "environment",
  "updated_at": "2026-03-15T10:00:00Z",
  "scope": "organization"
}
```

### Example (Claude Platform on AWS)

```bash
curl https://aws-external-anthropic.$AWS_REGION.api.aws/v1/environments/$ENVIRONMENT_ID/archive \
    -X POST \
    -H 'anthropic-version: 2026-10-21' \
    -H 'anthropic-beta: managed-agents-2026-04-01' \
    --aws-sigv4 "aws:amz:$AWS_REGION:aws-external-anthropic" \
    --user "$AWS_ACCESS_KEY_ID:$AWS_SECRET_ACCESS_KEY" \
    -H "x-amz-security-token: $AWS_SESSION_TOKEN" \
    -H "anthropic-workspace-id: $ANTHROPIC_AWS_WORKSPACE_ID"
```

### Example (Google Cloud, Anthropic managed)

```bash
curl https://claude.googleapis.com/v1/projects/$ANTHROPIC_GOOGLE_CLOUD_PROJECT/locations/global/workspaces/$ANTHROPIC_GOOGLE_CLOUD_WORKSPACE_ID/invoke/v1/environments/$ENVIRONMENT_ID/archive \
    -X POST \
    -H 'Content-Length: 0' \
    -H 'anthropic-version: 2026-10-21' \
    -H 'anthropic-beta: managed-agents-2026-04-01' \
    -H "Authorization: Bearer $(gcloud auth application-default print-access-token)"
```

## Domain types

### Beta Cloud Config

- `BetaCloudConfig object`

  `cloud` environment configuration.

  - `type: "cloud"`

    Environment type

  - `networking: BetaUnrestrictedNetwork or BetaLimitedNetwork`

    Network configuration policy.

    - `BetaUnrestrictedNetwork object`

      Unrestricted network access.

      - `type: "unrestricted"`

        Network policy type

    - `BetaLimitedNetwork object`

      Limited network access.

      - `type: "limited"`

        Network policy type

      - `allow_mcp_servers: boolean`

        Permits outbound access to MCP server endpoints configured on the agent, beyond those listed in the `allowed_hosts` array.

      - `allow_package_managers: boolean`

        Permits outbound access to public package registries (PyPI, npm, etc.) beyond those listed in the `allowed_hosts` array.

      - `allowed_hosts: array of string`

        Specifies domains the container can reach.

  - `packages: BetaPackages`

    Package manager configuration.

    - `type: optional "packages"`

      Package configuration type

      default: packages

    - `apt: array of string`

      Ubuntu/Debian packages to install

    - `cargo: array of string`

      Rust packages to install

    - `gem: array of string`

      Ruby packages to install

    - `go: array of string`

      Go packages to install

    - `npm: array of string`

      Node.js packages to install

    - `pip: array of string`

      Python packages to install

### Beta Cloud Config Params

- `BetaCloudConfigParams object`

  Request params for `cloud` environment configuration.

  Fields default to `null`; on update, omitted fields preserve the existing value.

  - `type: "cloud"`

    Environment type

  - `networking: optional BetaUnrestrictedNetwork or BetaLimitedNetworkParams or null`

    Network configuration policy. Omit on update to preserve the existing value.

    - `BetaUnrestrictedNetwork object`

      Unrestricted network access.

      - `type: "unrestricted"`

        Network policy type

    - `BetaLimitedNetworkParams object`

      Limited network request params.

      Fields default to `null`; on update, omitted fields preserve the existing value.

      - `type: "limited"`

        Network policy type

      - `allow_mcp_servers: optional boolean or null`

        Permits outbound access to MCP server endpoints configured on the agent, beyond those listed in the `allowed_hosts` array. Defaults to `false`.

      - `allow_package_managers: optional boolean or null`

        Permits outbound access to public package registries (PyPI, npm, etc.) beyond those listed in the `allowed_hosts` array. Defaults to `false` on creation. Must be `true` when `packages` are specified.

      - `allowed_hosts: optional array of string or null`

        Specifies domains the container can reach.

  - `packages: optional BetaPackagesParams or null`

    Package manager configuration. Under `limited` networking, requires `networking.allow_package_managers` to be `true`. Omit on update to preserve the existing value.

    - `type: optional "packages"`

      Package configuration type

      default: packages

    - `apt: optional array of string or null`

      Ubuntu/Debian packages to install

    - `cargo: optional array of string or null`

      Rust packages to install

    - `gem: optional array of string or null`

      Ruby packages to install

    - `go: optional array of string or null`

      Go packages to install

    - `npm: optional array of string or null`

      Node.js packages to install

    - `pip: optional array of string or null`

      Python packages to install
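
The constraint between `limited` networking and `packages` can be checked before a request is sent. A minimal sketch, assuming pip packages only and package names that need no JSON escaping; `build_cloud_config` and its arguments are hypothetical.

```bash
# Hypothetical helper.
# Usage: build_cloud_config limited|unrestricted true|false [PIP_PACKAGE...]
build_cloud_config() {
  network=$1
  allow_pm=$2
  shift 2
  # Packages under limited networking require allow_package_managers to be true.
  if [ "$network" = limited ] && [ "$#" -gt 0 ] && [ "$allow_pm" != true ]; then
    echo 'packages require allow_package_managers=true' >&2
    return 1
  fi
  # The unrestricted policy has no fields other than type.
  if [ "$network" = limited ]; then
    networking="{\"type\":\"limited\",\"allow_package_managers\":$allow_pm}"
  else
    networking='{"type":"unrestricted"}'
  fi
  # With no packages given, omit the field so an update preserves the existing value.
  if [ "$#" -eq 0 ]; then
    printf '{"type":"cloud","networking":%s}\n' "$networking"
    return 0
  fi
  # Assumption: package names contain no quotes or backslashes.
  pip=''
  for pkg in "$@"; do
    pip="$pip${pip:+,}\"$pkg\""
  done
  printf '{"type":"cloud","networking":%s,"packages":{"pip":[%s]}}\n' "$networking" "$pip"
}

build_cloud_config unrestricted false pandas numpy
# prints: {"type":"cloud","networking":{"type":"unrestricted"},"packages":{"pip":["pandas","numpy"]}}
```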

### Beta Environment

- `BetaEnvironment object`

  Unified Environment resource for both cloud and self-hosted environments.

  - `type: "environment"`

    The type of object (always `environment`)

    default: environment

  - `id: string`

    Environment identifier (e.g., `env_...`)

  - `archived_at: string or null`

    RFC 3339 timestamp of when the environment was archived, or `null` if not archived

  - `config: BetaCloudConfig or BetaSelfHostedConfig`

    Environment configuration (either Anthropic Cloud or self-hosted)

    - `BetaCloudConfig object`

      `cloud` environment configuration.

      - `type: "cloud"`

        Environment type

      - `networking: BetaUnrestrictedNetwork or BetaLimitedNetwork`

        Network configuration policy.

        - `BetaUnrestrictedNetwork object`

          Unrestricted network access.

          - `type: "unrestricted"`

            Network policy type

        - `BetaLimitedNetwork object`

          Limited network access.

          - `type: "limited"`

            Network policy type

          - `allow_mcp_servers: boolean`

            Permits outbound access to MCP server endpoints configured on the agent, beyond those listed in the `allowed_hosts` array.

          - `allow_package_managers: boolean`

            Permits outbound access to public package registries (PyPI, npm, etc.) beyond those listed in the `allowed_hosts` array.

          - `allowed_hosts: array of string`

            Specifies domains the container can reach.

      - `packages: BetaPackages`

        Package manager configuration.

        - `type: optional "packages"`

          Package configuration type

          default: packages

        - `apt: array of string`

          Ubuntu/Debian packages to install

        - `cargo: array of string`

          Rust packages to install

        - `gem: array of string`

          Ruby packages to install

        - `go: array of string`

          Go packages to install

        - `npm: array of string`

          Node.js packages to install

        - `pip: array of string`

          Python packages to install

    - `BetaSelfHostedConfig object`

      Configuration for self-hosted environments.

      - `type: "self_hosted"`

        Environment type

  - `created_at: string`

    RFC 3339 timestamp of when the environment was created

  - `description: string or null`

    User-provided description for the environment; null when unset

  - `metadata: map[string]`

    User-provided metadata key-value pairs

  - `name: string`

    Human-readable name for the environment

  - `updated_at: string`

    RFC 3339 timestamp when the environment was last updated

  - `scope: optional "organization" or "account"`

    The visibility scope for this environment. `organization` means visible to all accounts. `account` means visible only to the owning account.

    - `"organization"`

    - `"account"`

### Beta Environment Archived Error Details

- `BetaEnvironmentArchivedErrorDetails object`

  - `error_code: "environment_archived"`

### Beta Environment Create Disabled Error Details

- `BetaEnvironmentCreateDisabledErrorDetails object`

  - `error_code: "environment_create_disabled"`

### Beta Environment Delete Response

- `BetaEnvironmentDeleteResponse object`

  Response after deleting an environment.

  - `type: "environment_deleted"`

    The type of response

    default: environment_deleted

  - `environment_id: string`

    Environment identifier

  - `id: string`

    **Deprecated**: Use `environment_id` instead; `id` always has the same value.

    Environment identifier

### Beta Environment Not Found Error Details

- `BetaEnvironmentNotFoundErrorDetails object`

  - `error_code: "environment_not_found"`

### Beta Environment Update Disabled Error Details

- `BetaEnvironmentUpdateDisabledErrorDetails object`

  - `error_code: "environment_update_disabled"`

### Beta Invalid Config Type Change Error Details

- `BetaInvalidConfigTypeChangeErrorDetails object`

  - `error_code: "invalid_config_type_change"`

### Beta Invalid Metadata Error Details

- `BetaInvalidMetadataErrorDetails object`

  - `error_code: "invalid_metadata"`

### Beta Limited Network

- `BetaLimitedNetwork object`

  Limited network access.

  - `type: "limited"`

    Network policy type

  - `allow_mcp_servers: boolean`

    Permits outbound access to MCP server endpoints configured on the agent, beyond those listed in the `allowed_hosts` array.

  - `allow_package_managers: boolean`

    Permits outbound access to public package registries (PyPI, npm, etc.) beyond those listed in the `allowed_hosts` array.

  - `allowed_hosts: array of string`

    Specifies domains the container can reach.

### Beta Limited Network Params

- `BetaLimitedNetworkParams object`

  Request params for limited network access.

  Fields default to null. On update, omitted fields keep their existing values.

  - `type: "limited"`

    Network policy type

  - `allow_mcp_servers: optional boolean or null`

    Permits outbound access to MCP server endpoints configured on the agent, beyond those listed in the `allowed_hosts` array. Defaults to `false`.

  - `allow_package_managers: optional boolean or null`

    Permits outbound access to public package registries (PyPI, npm, etc.) beyond those listed in the `allowed_hosts` array. Defaults to `false` on creation. Must be `true` when `packages` are specified.

  - `allowed_hosts: optional array of string or null`

    Specifies domains the container can reach.
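
The sketch below contrasts a full `limited` policy with a partial one that relies on omitted fields being preserved on update. The variable names and the hostname `api.example.com` are placeholders, not values defined by the API.

```bash
# Full policy, e.g. at creation. The hostname is a placeholder.
NETWORKING_CREATE='{
  "type": "limited",
  "allowed_hosts": ["api.example.com"],
  "allow_package_managers": true,
  "allow_mcp_servers": false
}'

# Partial policy for an update: only allow_mcp_servers changes.
# The omitted fields keep their stored values.
NETWORKING_UPDATE='{
  "type": "limited",
  "allow_mcp_servers": true
}'

printf '%s\n' "$NETWORKING_CREATE" "$NETWORKING_UPDATE"
```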

### Beta Packages

- `BetaPackages object`

  Packages (and their versions) available in this environment.

  - `type: optional "packages"`

    Package configuration type

    default: packages

  - `apt: array of string`

    Ubuntu/Debian packages to install

  - `cargo: array of string`

    Rust packages to install

  - `gem: array of string`

    Ruby packages to install

  - `go: array of string`

    Go packages to install

  - `npm: array of string`

    Node.js packages to install

  - `pip: array of string`

    Python packages to install

### Beta Packages Params

- `BetaPackagesParams object`

  Specify packages (and optionally their versions) available in this environment.

  To pin a version, use the version syntax of the relevant package manager, e.g. `package==1.0.0` for `pip`. You are responsible for verifying that the package and version exist. An unversioned package installs the latest version.

  Under `limited` networking, specifying packages requires `networking.allow_package_managers` to be `true`.

  - `type: optional "packages"`

    Package configuration type

    default: packages

  - `apt: optional array of string or null`

    Ubuntu/Debian packages to install

  - `cargo: optional array of string or null`

    Rust packages to install

  - `gem: optional array of string or null`

    Ruby packages to install

  - `go: optional array of string or null`

    Go packages to install

  - `npm: optional array of string or null`

    Node.js packages to install

  - `pip: optional array of string or null`

    Python packages to install
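
A minimal sketch of a `cloud` configuration that combines pinned and unpinned packages with `limited` networking. The helper name `create_environment`, the chosen packages and versions, and the request body shape (`name` plus `config`) are assumptions for illustration; check the Create Environment body parameters before relying on them.

```bash
# Example packages only. Each manager uses its own version syntax.
# allow_package_managers must be true because packages are specified.
CONFIG='{
  "type": "cloud",
  "networking": {"type": "limited", "allow_package_managers": true},
  "packages": {
    "pip": ["requests==2.32.3"],
    "npm": ["typescript@5.4.5"],
    "apt": ["jq"]
  }
}'

# Hypothetical helper. Usage: create_environment NAME
# Assumes the body takes "name" and "config", and that NAME needs no JSON escaping.
create_environment() {
  curl -sS https://api.anthropic.com/v1/environments \
      -H 'Content-Type: application/json' \
      -H 'anthropic-version: 2026-10-21' \
      -H 'anthropic-beta: managed-agents-2026-04-01' \
      -H "Authorization: Bearer $ANTHROPIC_API_KEY" \
      -d "{\"name\": \"$1\", \"config\": $CONFIG}"
}
```

Here `jq` has no version, so the latest available version is installed.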

### Beta Self Hosted Config

- `BetaSelfHostedConfig object`

  Configuration for self-hosted environments.

  - `type: "self_hosted"`

    Environment type

### Beta Self Hosted Config Params

- `BetaSelfHostedConfigParams object`

  Request params for `self_hosted` environment configuration.

  - `type: "self_hosted"`

    Environment type

### Beta Unrestricted Network

- `BetaUnrestrictedNetwork object`

  Unrestricted network access.

  - `type: "unrestricted"`

    Network policy type

## Errors

### environment_archived

HTTP status 400

- `error_code: "environment_archived"`

  The environment is archived, so it cannot be updated.

  - `details: BetaEnvironmentArchivedErrorDetails`

    - `error_code: "environment_archived"`

### invalid_config_type_change

HTTP status 400

- `error_code: "invalid_config_type_change"`

  `config.type` differs from the environment's stored type, which cannot change after creation.

  - `details: BetaInvalidConfigTypeChangeErrorDetails`

    - `error_code: "invalid_config_type_change"`

### invalid_metadata

HTTP status 400

- `error_code: "invalid_metadata"`

  `metadata` has too many keys, a key or value that is too long, or a reserved key. The message names each problem.

  - `details: BetaInvalidMetadataErrorDetails`

    - `error_code: "invalid_metadata"`

### environment_create_disabled

HTTP status 403

- `error_code: "environment_create_disabled"`

  Anthropic has turned off creating environments for this organization. Existing environments still work.

  - `details: BetaEnvironmentCreateDisabledErrorDetails`

    - `error_code: "environment_create_disabled"`

### environment_update_disabled

HTTP status 403

- `error_code: "environment_update_disabled"`

  Anthropic has turned off updating environments for this organization. Existing environments still work as they are.

  - `details: BetaEnvironmentUpdateDisabledErrorDetails`

    - `error_code: "environment_update_disabled"`

### environment_not_found

HTTP status 404

- `error_code: "environment_not_found"`

  `settings.environment_id` does not name an environment the organization can access.

  - `details: BetaEnvironmentNotFoundErrorDetails`

    - `error_code: "environment_not_found"`
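
One way to act on these codes is to branch on `error_code` rather than on the HTTP status, since several codes share a status. In this sketch the helper name `explain_environment_error`, the suggested actions, and the trimmed sample body are illustrative assumptions.

```bash
# Hypothetical helper: reads an error body on stdin and prints a suggested action.
# The sed extraction is a shortcut; a JSON parser such as jq is more robust.
explain_environment_error() {
  code=$(sed -n 's/.*"error_code"[[:space:]]*:[[:space:]]*"\([^"]*\)".*/\1/p' | head -n 1)
  case "$code" in
    environment_archived)
      echo "archived: updates are rejected" ;;
    invalid_config_type_change)
      echo "create a new environment instead of changing config.type" ;;
    invalid_metadata)
      echo "fix the metadata problems named in the message" ;;
    environment_create_disabled|environment_update_disabled)
      echo "disabled for this organization" ;;
    environment_not_found)
      echo "check the environment ID" ;;
    *)
      echo "unrecognized error code" ;;
  esac
}

# Trimmed sample body (assumed shape) containing only the field read above.
echo '{"error":{"details":{"error_code":"environment_archived"}}}' | explain_environment_error
```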

## Environments › Work

### Get Work Item

**GET** `/v1/environments/{environment_id}/work/{work_id}`

Retrieve detailed information about a specific work item.

This endpoint accepts a Claude API key. It rejects the environment key and the work item's `secret`. On [Claude Platform on AWS](https://platform.claude.com/docs/en/build-with-claude/claude-platform-on-aws?sdk=http) or [Claude Models on Google Cloud (Anthropic managed)](https://platform.claude.com/docs/en/build-with-claude/claude-models-on-google-cloud/anthropic-managed?sdk=http), use that platform's credentials instead.

#### Path parameters

- `environment_id: string`

- `work_id: string`

#### Headers

- `"anthropic-version": optional string`

  The version of the Claude API you want to use.

  Read more about versioning and our version history [here](https://platform.claude.com/docs/en/api/versioning?sdk=http).

- `"anthropic-beta": optional array of AnthropicBeta`

  Optional header to specify the beta version(s) you want to use.

  - `string`

  - `"computer-use-2024-10-22"`

  - `"computer-use-2025-01-24"`

  - `"output-128k-2025-02-19"`

  - `"mcp-client-2025-04-04"`

  - `"mcp-client-2025-11-20"`

  - `"dev-full-thinking-2025-05-14"`

  - `"interleaved-thinking-2025-05-14"`

  - `"code-execution-2025-05-22"`

  - `"context-1m-2025-08-07"`

  - `"context-management-2025-06-27"`

  - `"model-context-window-exceeded-2025-08-26"`

  - `"fast-mode-2026-02-01"`

  - `"output-300k-2026-03-24"`

  - `"user-profiles-2026-03-24"`

  - `"user-profiles-2026-08-18"`

  - `"user-profiles-2026-09-04"`

  - `"advisor-tool-2026-03-01"`

  - `"managed-agents-2026-04-01"`

  - `"dreaming-2026-04-21"`

  - `"thinking-token-count-2026-05-13"`

  - `"server-side-fallback-2026-06-01"`

  - `"server-side-fallback-2026-07-01"`

  - `"fallback-credit-2026-06-01"`

  - `"fallback-credit-2026-07-01"`

  - `"agent-memory-2026-07-22"`

  - `"mid-conversation-tool-changes-2026-07-01"`

  - `"compact-2026-01-12"`

  - `"computer-use-2025-11-24"`

  - `"mcp-tunnels-2026-06-22"`

  - `"structured-outputs-2025-11-13"`

  - `"task-budgets-2026-03-13"`

  - `"thinking-display-updates-2026-08-18"`

  - `"mid-conversation-output-config-2026-07-01"`

  - `"thinking-binding-controls-2026-08-01"`

  - `"mid-conversation-system-clear-at-2026-08-21"`

  - `"compact-2026-09-04"`

  - `"inline-tools-2026-09-15"`

  - `"mcp-client-2026-09-15"`

  - `"ce-plugins-2026-09-01"`

  - `"spend-limit-reads-2026-09-26"`

  - `"telemetry-destinations-2026-08-11"`

  - `"webhooks-2026-10-07"`

  - `"admin-user-sign-out-2026-10-08"`

  - `"message-threads-2026-08-12"`

  - `"analytics-usage-cost-2026-08-24"`

  - `"experimental-claude-tag-2026-10-21"`

  - `"admin-ip-allowlist-2026-10-22"`

  - `"ce-claude-code-managed-settings-2026-10-06"`

  - `"ce-connectors-2026-09-16"`

  - `"ce-project-tags-2026-10-09"`

  - `"efs-2026-10-01"`

  - `"google-managed-data-controls-2026-09-01"`

  - `"mcp-client-2026-11-21"`

  - `"platform-efs-attestation-2026-11-05"`

  - `"resumption-2026-10-08"`

  - `"thinking-display-titles-2026-12-01"`

  - `"user-profiles-billing-2026-10-01"`

- `"anthropic-workspace-id": optional string`

  Optional header to select the Workspace for this request. The value is a Workspace ID (for example, `wrkspc_011CZkZaBF1tNoB5wlCeusgy`).

  Only needed for credentials that can act on more than one Workspace. A credential that belongs to a specific Workspace may omit it; if sent, it must match that Workspace.
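
Because the Workspace header is optional, a script can send it only when a value is configured. This is a sketch; the helper name `get_work` and the variable `WORKSPACE_ID` are assumptions.

```bash
# Hypothetical helper. Usage: get_work ENVIRONMENT_ID WORK_ID
# The last line expands to the header only when WORKSPACE_ID is set and non-empty.
get_work() {
  curl -sS "https://api.anthropic.com/v1/environments/$1/work/$2" \
      -H 'anthropic-version: 2026-10-21' \
      -H 'anthropic-beta: managed-agents-2026-04-01' \
      -H "Authorization: Bearer $ANTHROPIC_API_KEY" \
      ${WORKSPACE_ID:+-H "anthropic-workspace-id: $WORKSPACE_ID"}
}
```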

#### Returns

- `BetaSelfHostedWork object`

  Work resource representing a unit of work in a self-hosted environment.

  Work items are queued when sessions are created or when long-dormant sessions
  receive new messages. The environment worker polls for work to execute in a
  self-hosted sandbox.

  - `type: "work"`

    The type of object (always `work`)

    default: work

  - `id: string`

    Work identifier (e.g., `work_...`)

  - `acknowledged_at: string or null`

    RFC 3339 timestamp when the work item was acknowledged and assigned to a self-hosted sandbox

  - `created_at: string`

    RFC 3339 timestamp when the work item was created

  - `data: BetaSessionWorkData`

    The actual work to be performed

    - `type: "session"`

      Type of work data

    - `id: string`

      Session identifier (e.g., `session_...`)

  - `environment_id: string`

    Identifier of the environment this work item belongs to (e.g., `env_...`)

  - `latest_heartbeat_at: string or null`

    RFC 3339 timestamp of the most recent heartbeat

  - `metadata: map[string]`

    User-provided metadata key-value pairs associated with this work item

  - `secret: string or null`

    Credential payload used by the environment worker to execute this work item. May be populated when polling for work; null on all other retrieval paths.

  - `started_at: string or null`

    RFC 3339 timestamp when work execution started

  - `state: "queued" or "starting" or "active" or 2 more`

    Current state of the work item

    - `"queued"`

    - `"starting"`

    - `"active"`

    - `"stopping"`

    - `"stopped"`

  - `stop_requested_at: string or null`

    RFC 3339 timestamp when a stop was requested

  - `stopped_at: string or null`

    RFC 3339 timestamp when work execution stopped

#### Errors

Any method can also return the general [HTTP errors](https://platform.claude.com/docs/en/api/errors?sdk=http).

Each code below is the value of `error.details.error_code` in the response body.

- `claude_code_key_creator_not_member` (HTTP status 400)

  The API key belongs to the Claude Code workspace, and the user who created it is no longer a member of the organization or of that workspace.

- `organization_on_hold` (HTTP status 400)

  Anthropic has disabled the organization for trust and safety reasons. An organization disabled for any other reason, such as billing, does not get this code. `appeal_url`, when present, is where the organization can appeal.

#### Example

```bash
curl https://api.anthropic.com/v1/environments/$ENVIRONMENT_ID/work/$WORK_ID \
    -H 'anthropic-version: 2026-10-21' \
    -H 'anthropic-beta: managed-agents-2026-04-01' \
    -H "Authorization: Bearer $ANTHROPIC_API_KEY"
```

##### Response (200)

```json
{
  "id": "id",
  "acknowledged_at": "acknowledged_at",
  "created_at": "created_at",
  "data": {
    "id": "id",
    "type": "session"
  },
  "environment_id": "environment_id",
  "latest_heartbeat_at": "latest_heartbeat_at",
  "metadata": {
    "foo": "string"
  },
  "secret": "secret",
  "started_at": "started_at",
  "state": "queued",
  "stop_requested_at": "stop_requested_at",
  "stopped_at": "stopped_at",
  "type": "work"
}
```
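
The `state` field can be used to wait for a work item to reach `stopped`. In the sketch below, the helper names, the 2-second interval, and the 30-attempt limit are arbitrary choices for illustration.

```bash
# Hypothetical helper: prints the state of a work item.
# The sed extraction assumes no metadata key is also named "state".
work_state() {
  curl -sS "https://api.anthropic.com/v1/environments/$1/work/$2" \
      -H 'anthropic-version: 2026-10-21' \
      -H 'anthropic-beta: managed-agents-2026-04-01' \
      -H "Authorization: Bearer $ANTHROPIC_API_KEY" |
    sed -n 's/.*"state"[[:space:]]*:[[:space:]]*"\([^"]*\)".*/\1/p' | head -n 1
}

# Hypothetical helper. Usage: wait_until_stopped ENVIRONMENT_ID WORK_ID
# Returns 0 once the state is "stopped", or 1 after 30 attempts.
wait_until_stopped() {
  attempts=0
  while [ "$attempts" -lt 30 ]; do
    if [ "$(work_state "$1" "$2")" = "stopped" ]; then
      return 0
    fi
    attempts=$((attempts + 1))
    sleep 2
  done
  return 1
}
```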

#### Example (Claude Platform on AWS)

```bash
curl https://aws-external-anthropic.$AWS_REGION.api.aws/v1/environments/$ENVIRONMENT_ID/work/$WORK_ID \
    -H 'anthropic-version: 2026-10-21' \
    -H 'anthropic-beta: managed-agents-2026-04-01' \
    --aws-sigv4 "aws:amz:$AWS_REGION:aws-external-anthropic" \
    --user "$AWS_ACCESS_KEY_ID:$AWS_SECRET_ACCESS_KEY" \
    -H "x-amz-security-token: $AWS_SESSION_TOKEN" \
    -H "anthropic-workspace-id: $ANTHROPIC_AWS_WORKSPACE_ID"
```

#### Example (Google Cloud, Anthropic managed)

```bash
curl https://claude.googleapis.com/v1/projects/$ANTHROPIC_GOOGLE_CLOUD_PROJECT/locations/global/workspaces/$ANTHROPIC_GOOGLE_CLOUD_WORKSPACE_ID/invoke/v1/environments/$ENVIRONMENT_ID/work/$WORK_ID \
    -H 'anthropic-version: 2026-10-21' \
    -H 'anthropic-beta: managed-agents-2026-04-01' \
    -H "Authorization: Bearer $(gcloud auth application-default print-access-token)"
```

### Poll for Work

**GET** `/v1/environments/{environment_id}/work/poll`

Note: the pre-built environment worker provided in the SDKs and CLI calls this endpoint automatically to orchestrate sessions in self-hosted sandbox environments. It is documented here for reference; you do not need to call it directly.

Long poll for work items in the queue.

#### Path parameters

- `environment_id: string`

#### Query parameters

- `block_ms: optional number`

  How long to wait, in milliseconds, for work to arrive before returning. Must be between 1 and 999. If omitted, the request does not block and returns immediately when no work is available.

  minimum: 1

- `reclaim_older_than_ms: optional number`

  Reclaim unacknowledged work items older than this many milliseconds. If omitted, uses the default (5000ms).

  minimum: 1
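
A sketch of a long poll that sets both query parameters and checks the `block_ms` range locally. The helper name `poll_work`, the 10000 ms reclaim threshold, and the `WORKER_ID` variable with its `worker-1` fallback are assumptions.

```bash
# Hypothetical helper. Usage: poll_work ENVIRONMENT_ID [BLOCK_MS]
poll_work() {
  block_ms=${2:-999}
  # The documented range for block_ms is 1 to 999 milliseconds.
  if [ "$block_ms" -lt 1 ] || [ "$block_ms" -gt 999 ]; then
    echo "block_ms must be between 1 and 999" >&2
    return 1
  fi
  # -G sends the -d values as URL query parameters on a GET request.
  # The reclaim threshold and worker ID are example values.
  curl -sS -G "https://api.anthropic.com/v1/environments/$1/work/poll" \
      -d "block_ms=$block_ms" \
      -d 'reclaim_older_than_ms=10000' \
      -H "Anthropic-Worker-ID: ${WORKER_ID:-worker-1}" \
      -H 'anthropic-version: 2026-10-21' \
      -H 'anthropic-beta: managed-agents-2026-04-01' \
      -H "Authorization: Bearer $ANTHROPIC_API_KEY"
}
```

Since each call waits less than one second, a worker would typically repeat the call in a loop.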

#### Headers

- `"anthropic-version": optional string`

  The version of the Claude API you want to use.

  Read more about versioning and our version history [here](https://platform.claude.com/docs/en/api/versioning?sdk=http).

- `"anthropic-beta": optional array of AnthropicBeta`

  Optional header to specify the beta version(s) you want to use.

  - `string`

  - `"computer-use-2024-10-22"`

  - `"computer-use-2025-01-24"`

  - `"output-128k-2025-02-19"`

  - `"mcp-client-2025-04-04"`

  - `"mcp-client-2025-11-20"`

  - `"dev-full-thinking-2025-05-14"`

  - `"interleaved-thinking-2025-05-14"`

  - `"code-execution-2025-05-22"`

  - `"context-1m-2025-08-07"`

  - `"context-management-2025-06-27"`

  - `"model-context-window-exceeded-2025-08-26"`

  - `"fast-mode-2026-02-01"`

  - `"output-300k-2026-03-24"`

  - `"user-profiles-2026-03-24"`

  - `"user-profiles-2026-08-18"`

  - `"user-profiles-2026-09-04"`

  - `"advisor-tool-2026-03-01"`

  - `"managed-agents-2026-04-01"`

  - `"dreaming-2026-04-21"`

  - `"thinking-token-count-2026-05-13"`

  - `"server-side-fallback-2026-06-01"`

  - `"server-side-fallback-2026-07-01"`

  - `"fallback-credit-2026-06-01"`

  - `"fallback-credit-2026-07-01"`

  - `"agent-memory-2026-07-22"`

  - `"mid-conversation-tool-changes-2026-07-01"`

  - `"compact-2026-01-12"`

  - `"computer-use-2025-11-24"`

  - `"mcp-tunnels-2026-06-22"`

  - `"structured-outputs-2025-11-13"`

  - `"task-budgets-2026-03-13"`

  - `"thinking-display-updates-2026-08-18"`

  - `"mid-conversation-output-config-2026-07-01"`

  - `"thinking-binding-controls-2026-08-01"`

  - `"mid-conversation-system-clear-at-2026-08-21"`

  - `"compact-2026-09-04"`

  - `"inline-tools-2026-09-15"`

  - `"mcp-client-2026-09-15"`

  - `"ce-plugins-2026-09-01"`

  - `"spend-limit-reads-2026-09-26"`

  - `"telemetry-destinations-2026-08-11"`

  - `"webhooks-2026-10-07"`

  - `"admin-user-sign-out-2026-10-08"`

  - `"message-threads-2026-08-12"`

  - `"analytics-usage-cost-2026-08-24"`

  - `"experimental-claude-tag-2026-10-21"`

  - `"admin-ip-allowlist-2026-10-22"`

  - `"ce-claude-code-managed-settings-2026-10-06"`

  - `"ce-connectors-2026-09-16"`

  - `"ce-project-tags-2026-10-09"`

  - `"efs-2026-10-01"`

  - `"google-managed-data-controls-2026-09-01"`

  - `"mcp-client-2026-11-21"`

  - `"platform-efs-attestation-2026-11-05"`

  - `"resumption-2026-10-08"`

  - `"thinking-display-titles-2026-12-01"`

  - `"user-profiles-billing-2026-10-01"`

- `"Anthropic-Worker-ID": optional string`

  Unique identifier for the polling worker, used to track aggregated environment-level work metrics in Console.

#### Returns

- `BetaSelfHostedWork object`

  Work resource representing a unit of work in a self-hosted environment.

  Work items are queued when sessions are created or when long-dormant sessions
  receive new messages. The environment worker polls for work to execute in a
  self-hosted sandbox.

  - `type: "work"`

    The type of object (always `work`)

    default: work

  - `id: string`

    Work identifier (e.g., `work_...`)

  - `acknowledged_at: string or null`

    RFC 3339 timestamp when the work item was acknowledged and assigned to a self-hosted sandbox

  - `created_at: string`

    RFC 3339 timestamp when the work item was created

  - `data: BetaSessionWorkData`

    The actual work to be performed

    - `type: "session"`

      Type of work data

    - `id: string`

      Session identifier (e.g., `session_...`)

  - `environment_id: string`

    Identifier of the environment this work item belongs to (e.g., `env_...`)

  - `latest_heartbeat_at: string or null`

    RFC 3339 timestamp of the most recent heartbeat

  - `metadata: map[string]`

    User-provided metadata key-value pairs associated with this work item

  - `secret: string or null`

    Credential payload used by the environment worker to execute this work item. May be populated when polling for work; null on all other retrieval paths.

  - `started_at: string or null`

    RFC 3339 timestamp when work execution started

  - `state: "queued" or "starting" or "active" or 2 more`

    Current state of the work item

    - `"queued"`

    - `"starting"`

    - `"active"`

    - `"stopping"`

    - `"stopped"`

  - `stop_requested_at: string or null`

    RFC 3339 timestamp when a stop was requested

  - `stopped_at: string or null`

    RFC 3339 timestamp when work execution stopped

#### Example

```bash
curl https://api.anthropic.com/v1/environments/$ENVIRONMENT_ID/work/poll \
    -H 'anthropic-version: 2026-10-21' \
    -H 'anthropic-beta: managed-agents-2026-04-01' \
    -H "Authorization: Bearer $ANTHROPIC_API_KEY"
```

##### Response (200)

```json
{
  "id": "id",
  "acknowledged_at": "acknowledged_at",
  "created_at": "created_at",
  "data": {
    "id": "id",
    "type": "session"
  },
  "environment_id": "environment_id",
  "latest_heartbeat_at": "latest_heartbeat_at",
  "metadata": {
    "foo": "string"
  },
  "secret": "secret",
  "started_at": "started_at",
  "state": "queued",
  "stop_requested_at": "stop_requested_at",
  "stopped_at": "stopped_at",
  "type": "work"
}
```

#### Example (Claude Platform on AWS)

```bash
curl https://aws-external-anthropic.$AWS_REGION.api.aws/v1/environments/$ENVIRONMENT_ID/work/poll \
    -H 'anthropic-version: 2026-10-21' \
    -H 'anthropic-beta: managed-agents-2026-04-01' \
    --aws-sigv4 "aws:amz:$AWS_REGION:aws-external-anthropic" \
    --user "$AWS_ACCESS_KEY_ID:$AWS_SECRET_ACCESS_KEY" \
    -H "x-amz-security-token: $AWS_SESSION_TOKEN" \
    -H "anthropic-workspace-id: $ANTHROPIC_AWS_WORKSPACE_ID"
```

#### Example (Google Cloud, Anthropic managed)

```bash
curl https://claude.googleapis.com/v1/projects/$ANTHROPIC_GOOGLE_CLOUD_PROJECT/locations/global/workspaces/$ANTHROPIC_GOOGLE_CLOUD_WORKSPACE_ID/invoke/v1/environments/$ENVIRONMENT_ID/work/poll \
    -H 'anthropic-version: 2026-10-21' \
    -H 'anthropic-beta: managed-agents-2026-04-01' \
    -H "Authorization: Bearer $(gcloud auth application-default print-access-token)"
```

### Acknowledge Work

**POST** `/v1/environments/{environment_id}/work/{work_id}/ack`

Note: the pre-built environment worker provided in the SDKs and CLI calls this endpoint automatically to orchestrate sessions in self-hosted sandbox environments. It is documented here for reference; you do not need to call it directly.

Acknowledge receipt of a work item, which moves it from `queued` to `starting` and removes it from the queue.

#### Path parameters

- `environment_id: string`

- `work_id: string`

#### Headers

- `"anthropic-version": optional string`

  The version of the Claude API you want to use.

  Read more about versioning and our version history [here](https://platform.claude.com/docs/en/api/versioning?sdk=http).

- `"anthropic-beta": optional array of AnthropicBeta`

  Optional header to specify the beta version(s) you want to use.

  - `string`

  - `"computer-use-2024-10-22"`

  - `"computer-use-2025-01-24"`

  - `"output-128k-2025-02-19"`

  - `"mcp-client-2025-04-04"`

  - `"mcp-client-2025-11-20"`

  - `"dev-full-thinking-2025-05-14"`

  - `"interleaved-thinking-2025-05-14"`

  - `"code-execution-2025-05-22"`

  - `"context-1m-2025-08-07"`

  - `"context-management-2025-06-27"`

  - `"model-context-window-exceeded-2025-08-26"`

  - `"fast-mode-2026-02-01"`

  - `"output-300k-2026-03-24"`

  - `"user-profiles-2026-03-24"`

  - `"user-profiles-2026-08-18"`

  - `"user-profiles-2026-09-04"`

  - `"advisor-tool-2026-03-01"`

  - `"managed-agents-2026-04-01"`

  - `"dreaming-2026-04-21"`

  - `"thinking-token-count-2026-05-13"`

  - `"server-side-fallback-2026-06-01"`

  - `"server-side-fallback-2026-07-01"`

  - `"fallback-credit-2026-06-01"`

  - `"fallback-credit-2026-07-01"`

  - `"agent-memory-2026-07-22"`

  - `"mid-conversation-tool-changes-2026-07-01"`

  - `"compact-2026-01-12"`

  - `"computer-use-2025-11-24"`

  - `"mcp-tunnels-2026-06-22"`

  - `"structured-outputs-2025-11-13"`

  - `"task-budgets-2026-03-13"`

  - `"thinking-display-updates-2026-08-18"`

  - `"mid-conversation-output-config-2026-07-01"`

  - `"thinking-binding-controls-2026-08-01"`

  - `"mid-conversation-system-clear-at-2026-08-21"`

  - `"compact-2026-09-04"`

  - `"inline-tools-2026-09-15"`

  - `"mcp-client-2026-09-15"`

  - `"ce-plugins-2026-09-01"`

  - `"spend-limit-reads-2026-09-26"`

  - `"telemetry-destinations-2026-08-11"`

  - `"webhooks-2026-10-07"`

  - `"admin-user-sign-out-2026-10-08"`

  - `"message-threads-2026-08-12"`

  - `"analytics-usage-cost-2026-08-24"`

  - `"experimental-claude-tag-2026-10-21"`

  - `"admin-ip-allowlist-2026-10-22"`

  - `"ce-claude-code-managed-settings-2026-10-06"`

  - `"ce-connectors-2026-09-16"`

  - `"ce-project-tags-2026-10-09"`

  - `"efs-2026-10-01"`

  - `"google-managed-data-controls-2026-09-01"`

  - `"mcp-client-2026-11-21"`

  - `"platform-efs-attestation-2026-11-05"`

  - `"resumption-2026-10-08"`

  - `"thinking-display-titles-2026-12-01"`

  - `"user-profiles-billing-2026-10-01"`

#### Returns

- `BetaSelfHostedWork object`

  Work resource representing a unit of work in a self-hosted environment.

  Work items are queued when sessions are created or when long-dormant sessions
  receive new messages. The environment worker polls for work to execute in a
  self-hosted sandbox.

  - `type: "work"`

    The type of object (always `work`)

    default: work

  - `id: string`

    Work identifier (e.g., `work_...`)

  - `acknowledged_at: string or null`

    RFC 3339 timestamp when the work item was acknowledged and assigned to a self-hosted sandbox

  - `created_at: string`

    RFC 3339 timestamp when the work item was created

  - `data: BetaSessionWorkData`

    The actual work to be performed

    - `type: "session"`

      Type of work data

    - `id: string`

      Session identifier (e.g., `session_...`)

  - `environment_id: string`

    Identifier of the environment this work item belongs to (e.g., `env_...`)

  - `latest_heartbeat_at: string or null`

    RFC 3339 timestamp of the most recent heartbeat

  - `metadata: map[string]`

    User-provided metadata key-value pairs associated with this work item

  - `secret: string or null`

    Credential payload used by the environment worker to execute this work item. May be populated when polling for work; null on all other retrieval paths.

  - `started_at: string or null`

    RFC 3339 timestamp when work execution started

  - `state: "queued" or "starting" or "active" or 2 more`

    Current state of the work item

    - `"queued"`

    - `"starting"`

    - `"active"`

    - `"stopping"`

    - `"stopped"`

  - `stop_requested_at: string or null`

    RFC 3339 timestamp when a stop was requested

  - `stopped_at: string or null`

    RFC 3339 timestamp when work execution stopped

#### Example

```bash
curl https://api.anthropic.com/v1/environments/$ENVIRONMENT_ID/work/$WORK_ID/ack \
    -X POST \
    -H 'Content-Length: 0' \
    -H 'anthropic-version: 2026-10-21' \
    -H 'anthropic-beta: managed-agents-2026-04-01' \
    -H "Authorization: Bearer $ANTHROPIC_API_KEY"
```

##### Response (200)

```json
{
  "id": "id",
  "acknowledged_at": "acknowledged_at",
  "created_at": "created_at",
  "data": {
    "id": "id",
    "type": "session"
  },
  "environment_id": "environment_id",
  "latest_heartbeat_at": "latest_heartbeat_at",
  "metadata": {
    "foo": "string"
  },
  "secret": "secret",
  "started_at": "started_at",
  "state": "queued",
  "stop_requested_at": "stop_requested_at",
  "stopped_at": "stopped_at",
  "type": "work"
}
```
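
Polling and acknowledging are used together, because unacknowledged items can be reclaimed. This sketch is not the pre-built worker's implementation: the helper names are hypothetical.

```bash
# Hypothetical wrapper that adds the common headers. -f makes HTTP errors fail.
api() {
  curl -sSf \
      -H 'anthropic-version: 2026-10-21' \
      -H 'anthropic-beta: managed-agents-2026-04-01' \
      -H "Authorization: Bearer $ANTHROPIC_API_KEY" \
      "$@"
}

# Hypothetical helper. Usage: claim_next_work ENVIRONMENT_ID
# Prints the acknowledged work ID, or returns non-zero if nothing was claimed.
claim_next_work() {
  base="https://api.anthropic.com/v1/environments/$1/work"
  # Match on the work_ prefix so the nested session ID in "data" is skipped.
  work_id=$(api "$base/poll?block_ms=999" |
    sed -n 's/.*"id"[[:space:]]*:[[:space:]]*"\(work_[^"]*\)".*/\1/p' | head -n 1)
  # Without a work ID there is nothing to acknowledge.
  if [ -z "$work_id" ]; then
    return 1
  fi
  api -X POST -H 'Content-Length: 0' "$base/$work_id/ack" >/dev/null &&
    echo "$work_id"
}
```

A real worker would also keep the `secret` from the poll response, since it is null on all other retrieval paths.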

#### Example (Claude Platform on AWS)

```bash
curl https://aws-external-anthropic.$AWS_REGION.api.aws/v1/environments/$ENVIRONMENT_ID/work/$WORK_ID/ack \
    -X POST \
    -H 'anthropic-version: 2026-10-21' \
    -H 'anthropic-beta: managed-agents-2026-04-01' \
    --aws-sigv4 "aws:amz:$AWS_REGION:aws-external-anthropic" \
    --user "$AWS_ACCESS_KEY_ID:$AWS_SECRET_ACCESS_KEY" \
    -H "x-amz-security-token: $AWS_SESSION_TOKEN" \
    -H "anthropic-workspace-id: $ANTHROPIC_AWS_WORKSPACE_ID"
```

#### Example (Google Cloud, Anthropic managed)

```bash
curl https://claude.googleapis.com/v1/projects/$ANTHROPIC_GOOGLE_CLOUD_PROJECT/locations/global/workspaces/$ANTHROPIC_GOOGLE_CLOUD_WORKSPACE_ID/invoke/v1/environments/$ENVIRONMENT_ID/work/$WORK_ID/ack \
    -X POST \
    -H 'Content-Length: 0' \
    -H 'anthropic-version: 2026-10-21' \
    -H 'anthropic-beta: managed-agents-2026-04-01' \
    -H "Authorization: Bearer $(gcloud auth application-default print-access-token)"
```

### Record Heartbeat

**POST** `/v1/environments/{environment_id}/work/{work_id}/heartbeat`

Note: the pre-built environment worker provided in the SDKs and CLI calls this endpoint automatically to orchestrate sessions in self-hosted sandbox environments. It is documented here for reference; you do not need to call it directly.

Record a heartbeat for a work item to maintain its lease.

#### Path parameters

- `environment_id: string`

- `work_id: string`

#### Query parameters

- `desired_ttl_seconds: optional number`

  Desired lease TTL, in seconds

- `expected_last_heartbeat: optional string`

  Expected `last_heartbeat` value for a conditional update (optimistic concurrency). On the first heartbeat, send the literal `NO_HEARTBEAT` to claim an unclaimed lease. On subsequent heartbeats, echo the server's previous `last_heartbeat` value exactly. The server returns 412 Precondition Failed if the stored value does not match. It does not compare the value when the work item is `stopping` or `stopped`.
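
The sketch below shows how each `last_heartbeat` value feeds the next request. The helper names and the 60-second TTL are assumptions for illustration.

```bash
# Hypothetical helper. Usage: heartbeat ENVIRONMENT_ID WORK_ID EXPECTED
# Prints the new last_heartbeat value, or nothing if the request failed.
# -G moves the data into the query string; -X POST keeps the method as POST.
# --data-urlencode protects characters such as "+" in a timestamp offset.
heartbeat() {
  curl -sSf -G -X POST \
      "https://api.anthropic.com/v1/environments/$1/work/$2/heartbeat" \
      --data-urlencode "expected_last_heartbeat=$3" \
      -d 'desired_ttl_seconds=60' \
      -H 'Content-Length: 0' \
      -H 'anthropic-version: 2026-10-21' \
      -H 'anthropic-beta: managed-agents-2026-04-01' \
      -H "Authorization: Bearer $ANTHROPIC_API_KEY" |
    sed -n 's/.*"last_heartbeat"[[:space:]]*:[[:space:]]*"\([^"]*\)".*/\1/p'
}

# Hypothetical helper: claims the lease, then renews it once.
claim_and_renew() {
  last=$(heartbeat "$1" "$2" NO_HEARTBEAT)
  if [ -z "$last" ]; then
    return 1
  fi
  # Echo the server's value back unchanged.
  heartbeat "$1" "$2" "$last"
}
```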

#### Headers

- `"anthropic-version": optional string`

  The version of the Claude API you want to use.

  Read more about versioning and our version history [here](https://platform.claude.com/docs/en/api/versioning?sdk=http).

- `"anthropic-beta": optional array of AnthropicBeta`

  Optional header to specify the beta version(s) you want to use.

  - `string`

  - `"computer-use-2024-10-22"`

  - `"computer-use-2025-01-24"`

  - `"output-128k-2025-02-19"`

  - `"mcp-client-2025-04-04"`

  - `"mcp-client-2025-11-20"`

  - `"dev-full-thinking-2025-05-14"`

  - `"interleaved-thinking-2025-05-14"`

  - `"code-execution-2025-05-22"`

  - `"context-1m-2025-08-07"`

  - `"context-management-2025-06-27"`

  - `"model-context-window-exceeded-2025-08-26"`

  - `"fast-mode-2026-02-01"`

  - `"output-300k-2026-03-24"`

  - `"user-profiles-2026-03-24"`

  - `"user-profiles-2026-08-18"`

  - `"user-profiles-2026-09-04"`

  - `"advisor-tool-2026-03-01"`

  - `"managed-agents-2026-04-01"`

  - `"dreaming-2026-04-21"`

  - `"thinking-token-count-2026-05-13"`

  - `"server-side-fallback-2026-06-01"`

  - `"server-side-fallback-2026-07-01"`

  - `"fallback-credit-2026-06-01"`

  - `"fallback-credit-2026-07-01"`

  - `"agent-memory-2026-07-22"`

  - `"mid-conversation-tool-changes-2026-07-01"`

  - `"compact-2026-01-12"`

  - `"computer-use-2025-11-24"`

  - `"mcp-tunnels-2026-06-22"`

  - `"structured-outputs-2025-11-13"`

  - `"task-budgets-2026-03-13"`

  - `"thinking-display-updates-2026-08-18"`

  - `"mid-conversation-output-config-2026-07-01"`

  - `"thinking-binding-controls-2026-08-01"`

  - `"mid-conversation-system-clear-at-2026-08-21"`

  - `"compact-2026-09-04"`

  - `"inline-tools-2026-09-15"`

  - `"mcp-client-2026-09-15"`

  - `"ce-plugins-2026-09-01"`

  - `"spend-limit-reads-2026-09-26"`

  - `"telemetry-destinations-2026-08-11"`

  - `"webhooks-2026-10-07"`

  - `"admin-user-sign-out-2026-10-08"`

  - `"message-threads-2026-08-12"`

  - `"analytics-usage-cost-2026-08-24"`

  - `"experimental-claude-tag-2026-10-21"`

  - `"admin-ip-allowlist-2026-10-22"`

  - `"ce-claude-code-managed-settings-2026-10-06"`

  - `"ce-connectors-2026-09-16"`

  - `"ce-project-tags-2026-10-09"`

  - `"efs-2026-10-01"`

  - `"google-managed-data-controls-2026-09-01"`

  - `"mcp-client-2026-11-21"`

  - `"platform-efs-attestation-2026-11-05"`

  - `"resumption-2026-10-08"`

  - `"thinking-display-titles-2026-12-01"`

  - `"user-profiles-billing-2026-10-01"`

#### Returns

- `BetaSelfHostedWorkHeartbeatResponse object`

  Response after recording a heartbeat for a work item.

  - `type: "work_heartbeat"`

    The type of response

    default: work_heartbeat

  - `last_heartbeat: string`

    RFC 3339 timestamp of the most recent heartbeat recorded for this work item, or an empty string if none has been recorded

  - `lease_extended: boolean`

    Whether the heartbeat succeeded in extending the lease

  - `state: "queued" or "starting" or "active" or 2 more`

    Current state of the work item (active/stopping/stopped)

    - `"queued"`

    - `"starting"`

    - `"active"`

    - `"stopping"`

    - `"stopped"`

  - `ttl_seconds: number`

    Effective TTL applied to the lease, in seconds

#### Errors

Any method can also return the general [HTTP errors](https://platform.claude.com/docs/en/api/errors?sdk=http).

Each code below is the value of `error.details.error_code` in the response body.

- `heartbeat_precondition_failed` (HTTP status 412)

  `expected_last_heartbeat` does not match the stored heartbeat, so another worker may hold the lease.
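
One way to separate this lease conflict from other failures, sketched under assumptions: `classify_heartbeat_result` and its output labels are hypothetical, the sample body is trimmed to the `error.details.error_code` path, and `sed` stands in for a proper JSON parser.

```bash
# Hypothetical helper: label a heartbeat result from its HTTP status and body.
classify_heartbeat_result() {
  local http_status="$1" body="$2" code

  # Simple text match on "error_code"; a JSON parser is more robust.
  code=$(printf '%s\n' "$body" | sed -n 's/.*"error_code": *"\([^"]*\)".*/\1/p')

  if [ "$http_status" = "200" ]; then
    echo "ok"
  elif [ "$http_status" = "412" ] && [ "$code" = "heartbeat_precondition_failed" ]; then
    # Another worker may hold the lease.
    echo "lease_conflict"
  else
    echo "error"
  fi
}

# Trimmed, illustrative error body.
classify_heartbeat_result 412 \
    '{"error": {"details": {"error_code": "heartbeat_precondition_failed"}}}'   # prints "lease_conflict"
```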

#### Example

```bash
curl https://api.anthropic.com/v1/environments/$ENVIRONMENT_ID/work/$WORK_ID/heartbeat \
    -X POST \
    -H 'Content-Length: 0' \
    -H 'anthropic-version: 2026-10-21' \
    -H 'anthropic-beta: managed-agents-2026-04-01' \
    -H "Authorization: Bearer $ANTHROPIC_API_KEY"
```

##### Response (200)

```json
{
  "last_heartbeat": "last_heartbeat",
  "lease_extended": true,
  "state": "queued",
  "ttl_seconds": 0,
  "type": "work_heartbeat"
}
```

#### Example (Claude Platform on AWS)

```bash
curl https://aws-external-anthropic.$AWS_REGION.api.aws/v1/environments/$ENVIRONMENT_ID/work/$WORK_ID/heartbeat \
    -X POST \
    -H 'anthropic-version: 2026-10-21' \
    -H 'anthropic-beta: managed-agents-2026-04-01' \
    --aws-sigv4 "aws:amz:$AWS_REGION:aws-external-anthropic" \
    --user "$AWS_ACCESS_KEY_ID:$AWS_SECRET_ACCESS_KEY" \
    -H "x-amz-security-token: $AWS_SESSION_TOKEN" \
    -H "anthropic-workspace-id: $ANTHROPIC_AWS_WORKSPACE_ID"
```

#### Example (Google Cloud, Anthropic managed)

```bash
curl https://claude.googleapis.com/v1/projects/$ANTHROPIC_GOOGLE_CLOUD_PROJECT/locations/global/workspaces/$ANTHROPIC_GOOGLE_CLOUD_WORKSPACE_ID/invoke/v1/environments/$ENVIRONMENT_ID/work/$WORK_ID/heartbeat \
    -X POST \
    -H 'Content-Length: 0' \
    -H 'anthropic-version: 2026-10-21' \
    -H 'anthropic-beta: managed-agents-2026-04-01' \
    -H "Authorization: Bearer $(gcloud auth application-default print-access-token)"
```

### Stop Work

**POST** `/v1/environments/{environment_id}/work/{work_id}/stop`

Stop a work item, initiating graceful or forced shutdown.

#### Path parameters

- `environment_id: string`

- `work_id: string`

#### Headers

- `"anthropic-version": optional string`

  The version of the Claude API you want to use.

  Read more about versioning and our version history [here](https://platform.claude.com/docs/en/api/versioning?sdk=http).

- `"anthropic-beta": optional array of AnthropicBeta`

  Optional header to specify the beta version(s) you want to use.

  - `string`

  - `"computer-use-2024-10-22"`

  - `"computer-use-2025-01-24"`

  - `"output-128k-2025-02-19"`

  - `"mcp-client-2025-04-04"`

  - `"mcp-client-2025-11-20"`

  - `"dev-full-thinking-2025-05-14"`

  - `"interleaved-thinking-2025-05-14"`

  - `"code-execution-2025-05-22"`

  - `"context-1m-2025-08-07"`

  - `"context-management-2025-06-27"`

  - `"model-context-window-exceeded-2025-08-26"`

  - `"fast-mode-2026-02-01"`

  - `"output-300k-2026-03-24"`

  - `"user-profiles-2026-03-24"`

  - `"user-profiles-2026-08-18"`

  - `"user-profiles-2026-09-04"`

  - `"advisor-tool-2026-03-01"`

  - `"managed-agents-2026-04-01"`

  - `"dreaming-2026-04-21"`

  - `"thinking-token-count-2026-05-13"`

  - `"server-side-fallback-2026-06-01"`

  - `"server-side-fallback-2026-07-01"`

  - `"fallback-credit-2026-06-01"`

  - `"fallback-credit-2026-07-01"`

  - `"agent-memory-2026-07-22"`

  - `"mid-conversation-tool-changes-2026-07-01"`

  - `"compact-2026-01-12"`

  - `"computer-use-2025-11-24"`

  - `"mcp-tunnels-2026-06-22"`

  - `"structured-outputs-2025-11-13"`

  - `"task-budgets-2026-03-13"`

  - `"thinking-display-updates-2026-08-18"`

  - `"mid-conversation-output-config-2026-07-01"`

  - `"thinking-binding-controls-2026-08-01"`

  - `"mid-conversation-system-clear-at-2026-08-21"`

  - `"compact-2026-09-04"`

  - `"inline-tools-2026-09-15"`

  - `"mcp-client-2026-09-15"`

  - `"ce-plugins-2026-09-01"`

  - `"spend-limit-reads-2026-09-26"`

  - `"telemetry-destinations-2026-08-11"`

  - `"webhooks-2026-10-07"`

  - `"admin-user-sign-out-2026-10-08"`

  - `"message-threads-2026-08-12"`

  - `"analytics-usage-cost-2026-08-24"`

  - `"experimental-claude-tag-2026-10-21"`

  - `"admin-ip-allowlist-2026-10-22"`

  - `"ce-claude-code-managed-settings-2026-10-06"`

  - `"ce-connectors-2026-09-16"`

  - `"ce-project-tags-2026-10-09"`

  - `"efs-2026-10-01"`

  - `"google-managed-data-controls-2026-09-01"`

  - `"mcp-client-2026-11-21"`

  - `"platform-efs-attestation-2026-11-05"`

  - `"resumption-2026-10-08"`

  - `"thinking-display-titles-2026-12-01"`

  - `"user-profiles-billing-2026-10-01"`

- `"anthropic-workspace-id": optional string`

  Optional header to select the Workspace for this request. The value is a Workspace ID (for example, `wrkspc_011CZkZaBF1tNoB5wlCeusgy`).

  Only needed for credentials that can act on more than one Workspace. A credential that belongs to a specific Workspace may omit it; if sent, it must match that Workspace.

#### Body parameters

- `force: optional boolean`

  If `true`, stop the work item immediately, skipping graceful shutdown

  default: false
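
A minimal sketch that sends `force` explicitly, so one call covers both shutdown modes. The wrapper name `stop_work` is hypothetical, and it assumes `ENVIRONMENT_ID`, `WORK_ID`, and `ANTHROPIC_API_KEY` are set.

```bash
# Hypothetical wrapper: the first argument is the JSON boolean for "force".
stop_work() {
  local force="${1:-false}"   # matches the documented default

  curl "https://api.anthropic.com/v1/environments/$ENVIRONMENT_ID/work/$WORK_ID/stop" \
      -H 'Content-Type: application/json' \
      -H 'anthropic-version: 2026-10-21' \
      -H 'anthropic-beta: managed-agents-2026-04-01' \
      -H "Authorization: Bearer $ANTHROPIC_API_KEY" \
      -d "{\"force\": $force}"
}
```

Run `stop_work` for a graceful shutdown or `stop_work true` for a forced one.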

#### Returns

- `BetaSelfHostedWork object`

  Work resource representing a unit of work in a self-hosted environment.

  Work items are queued when sessions are created or when long-dormant sessions
  receive new messages. The environment worker polls for work to execute in a
  self-hosted sandbox.

  - `type: "work"`

    The type of object (always `work`)

    default: work

  - `id: string`

    Work identifier (e.g., `work_...`)

  - `acknowledged_at: string or null`

    RFC 3339 timestamp when the work item was acknowledged and assigned to a self-hosted sandbox

  - `created_at: string`

    RFC 3339 timestamp when the work item was created

  - `data: BetaSessionWorkData`

    The actual work to be performed

    - `type: "session"`

      Type of work data

    - `id: string`

      Session identifier (e.g., `session_...`)

  - `environment_id: string`

    Identifier of the environment this work item belongs to (e.g., `env_...`)

  - `latest_heartbeat_at: string or null`

    RFC 3339 timestamp of the most recent heartbeat

  - `metadata: map[string]`

    User-provided metadata key-value pairs associated with this work item

  - `secret: string or null`

    Credential payload used by the environment worker to execute this work item. May be populated when polling for work; null on all other retrieval paths.

  - `started_at: string or null`

    RFC 3339 timestamp when work execution started

  - `state: "queued" or "starting" or "active" or 2 more`

    Current state of the work item

    - `"queued"`

    - `"starting"`

    - `"active"`

    - `"stopping"`

    - `"stopped"`

  - `stop_requested_at: string or null`

    RFC 3339 timestamp when a stop was requested

  - `stopped_at: string or null`

    RFC 3339 timestamp when work execution stopped

#### Errors

Any method can also return the general [HTTP errors](https://platform.claude.com/docs/en/api/errors?sdk=http).

Each code below is the value of `error.details.error_code` in the response body.

- `claude_code_key_creator_not_member` (HTTP status 400)

  The API key belongs to the Claude Code workspace, and the user who created it is no longer a member of the organization or of that workspace.

- `organization_on_hold` (HTTP status 400)

  Anthropic has disabled the organization for trust and safety reasons. An organization disabled for any other reason, such as billing, does not get this code. `appeal_url`, when present, is where the organization can appeal.

#### Example

```bash
curl https://api.anthropic.com/v1/environments/$ENVIRONMENT_ID/work/$WORK_ID/stop \
    -H 'Content-Type: application/json' \
    -H 'anthropic-version: 2026-10-21' \
    -H 'anthropic-beta: managed-agents-2026-04-01' \
    -H "Authorization: Bearer $ANTHROPIC_API_KEY" \
    -d '{}'
```

##### Response (200)

```json
{
  "id": "id",
  "acknowledged_at": "acknowledged_at",
  "created_at": "created_at",
  "data": {
    "id": "id",
    "type": "session"
  },
  "environment_id": "environment_id",
  "latest_heartbeat_at": "latest_heartbeat_at",
  "metadata": {
    "foo": "string"
  },
  "secret": "secret",
  "started_at": "started_at",
  "state": "queued",
  "stop_requested_at": "stop_requested_at",
  "stopped_at": "stopped_at",
  "type": "work"
}
```

#### Example (Claude Platform on AWS)

```bash
curl https://aws-external-anthropic.$AWS_REGION.api.aws/v1/environments/$ENVIRONMENT_ID/work/$WORK_ID/stop \
    -H 'Content-Type: application/json' \
    -H 'anthropic-version: 2026-10-21' \
    -H 'anthropic-beta: managed-agents-2026-04-01' \
    --aws-sigv4 "aws:amz:$AWS_REGION:aws-external-anthropic" \
    --user "$AWS_ACCESS_KEY_ID:$AWS_SECRET_ACCESS_KEY" \
    -H "x-amz-security-token: $AWS_SESSION_TOKEN" \
    -H "anthropic-workspace-id: $ANTHROPIC_AWS_WORKSPACE_ID" \
    -d '{}'
```

#### Example (Google Cloud, Anthropic managed)

```bash
curl https://claude.googleapis.com/v1/projects/$ANTHROPIC_GOOGLE_CLOUD_PROJECT/locations/global/workspaces/$ANTHROPIC_GOOGLE_CLOUD_WORKSPACE_ID/invoke/v1/environments/$ENVIRONMENT_ID/work/$WORK_ID/stop \
    -H 'Content-Type: application/json' \
    -H 'anthropic-version: 2026-10-21' \
    -H 'anthropic-beta: managed-agents-2026-04-01' \
    -H "Authorization: Bearer $(gcloud auth application-default print-access-token)" \
    -d '{}'
```

### List Work Items

**GET** `/v1/environments/{environment_id}/work`

List work items in an environment.

This endpoint accepts the environment key as a bearer token. It rejects a Claude API key. On [Claude Platform on AWS](https://platform.claude.com/docs/en/build-with-claude/claude-platform-on-aws?sdk=http) or [Claude Models on Google Cloud (Anthropic managed)](https://platform.claude.com/docs/en/build-with-claude/claude-models-on-google-cloud/anthropic-managed?sdk=http), use that platform's credentials instead.

#### Path parameters

- `environment_id: string`

#### Query parameters

- `limit: optional number`

  Maximum number of work items to return

  default: 20, minimum: 1, maximum: 1000

- `page: optional string`

  Opaque pagination cursor, taken from `next_page` in the previous response

#### Headers

- `"anthropic-version": optional string`

  The version of the Claude API you want to use.

  Read more about versioning and our version history [here](https://platform.claude.com/docs/en/api/versioning?sdk=http).

- `"anthropic-beta": optional array of AnthropicBeta`

  Optional header to specify the beta version(s) you want to use.

  - `string`

  - `"computer-use-2024-10-22"`

  - `"computer-use-2025-01-24"`

  - `"output-128k-2025-02-19"`

  - `"mcp-client-2025-04-04"`

  - `"mcp-client-2025-11-20"`

  - `"dev-full-thinking-2025-05-14"`

  - `"interleaved-thinking-2025-05-14"`

  - `"code-execution-2025-05-22"`

  - `"context-1m-2025-08-07"`

  - `"context-management-2025-06-27"`

  - `"model-context-window-exceeded-2025-08-26"`

  - `"fast-mode-2026-02-01"`

  - `"output-300k-2026-03-24"`

  - `"user-profiles-2026-03-24"`

  - `"user-profiles-2026-08-18"`

  - `"user-profiles-2026-09-04"`

  - `"advisor-tool-2026-03-01"`

  - `"managed-agents-2026-04-01"`

  - `"dreaming-2026-04-21"`

  - `"thinking-token-count-2026-05-13"`

  - `"server-side-fallback-2026-06-01"`

  - `"server-side-fallback-2026-07-01"`

  - `"fallback-credit-2026-06-01"`

  - `"fallback-credit-2026-07-01"`

  - `"agent-memory-2026-07-22"`

  - `"mid-conversation-tool-changes-2026-07-01"`

  - `"compact-2026-01-12"`

  - `"computer-use-2025-11-24"`

  - `"mcp-tunnels-2026-06-22"`

  - `"structured-outputs-2025-11-13"`

  - `"task-budgets-2026-03-13"`

  - `"thinking-display-updates-2026-08-18"`

  - `"mid-conversation-output-config-2026-07-01"`

  - `"thinking-binding-controls-2026-08-01"`

  - `"mid-conversation-system-clear-at-2026-08-21"`

  - `"compact-2026-09-04"`

  - `"inline-tools-2026-09-15"`

  - `"mcp-client-2026-09-15"`

  - `"ce-plugins-2026-09-01"`

  - `"spend-limit-reads-2026-09-26"`

  - `"telemetry-destinations-2026-08-11"`

  - `"webhooks-2026-10-07"`

  - `"admin-user-sign-out-2026-10-08"`

  - `"message-threads-2026-08-12"`

  - `"analytics-usage-cost-2026-08-24"`

  - `"experimental-claude-tag-2026-10-21"`

  - `"admin-ip-allowlist-2026-10-22"`

  - `"ce-claude-code-managed-settings-2026-10-06"`

  - `"ce-connectors-2026-09-16"`

  - `"ce-project-tags-2026-10-09"`

  - `"efs-2026-10-01"`

  - `"google-managed-data-controls-2026-09-01"`

  - `"mcp-client-2026-11-21"`

  - `"platform-efs-attestation-2026-11-05"`

  - `"resumption-2026-10-08"`

  - `"thinking-display-titles-2026-12-01"`

  - `"user-profiles-billing-2026-10-01"`

#### Returns

- `BetaSelfHostedWorkListResponse object`

  Response when listing work items with cursor-based pagination.

  - `data: array of BetaSelfHostedWork`

    List of work items

    - `type: "work"`

      The type of object (always `work`)

      default: work

    - `id: string`

      Work identifier (e.g., `work_...`)

    - `acknowledged_at: string or null`

      RFC 3339 timestamp when the work item was acknowledged and assigned to a self-hosted sandbox

    - `created_at: string`

      RFC 3339 timestamp when the work item was created

    - `data: BetaSessionWorkData`

      The actual work to be performed

      - `type: "session"`

        Type of work data

      - `id: string`

        Session identifier (e.g., `session_...`)

    - `environment_id: string`

      Identifier of the environment this work item belongs to (e.g., `env_...`)

    - `latest_heartbeat_at: string or null`

      RFC 3339 timestamp of the most recent heartbeat

    - `metadata: map[string]`

      User-provided metadata key-value pairs associated with this work item

    - `secret: string or null`

      Credential payload used by the environment worker to execute this work item. May be populated when polling for work; null on all other retrieval paths.

    - `started_at: string or null`

      RFC 3339 timestamp when work execution started

    - `state: "queued" or "starting" or "active" or 2 more`

      Current state of the work item

      - `"queued"`

      - `"starting"`

      - `"active"`

      - `"stopping"`

      - `"stopped"`

    - `stop_requested_at: string or null`

      RFC 3339 timestamp when a stop was requested

    - `stopped_at: string or null`

      RFC 3339 timestamp when work execution stopped

  - `next_page: string or null`

    Opaque cursor for fetching the next page of results

#### Example

```bash
curl https://api.anthropic.com/v1/environments/$ENVIRONMENT_ID/work \
    -H 'anthropic-version: 2026-10-21' \
    -H 'anthropic-beta: managed-agents-2026-04-01' \
    -H "Authorization: Bearer $ANTHROPIC_API_KEY"
```

##### Response (200)

```json
{
  "data": [
    {
      "id": "id",
      "acknowledged_at": "acknowledged_at",
      "created_at": "created_at",
      "data": {
        "id": "id",
        "type": "session"
      },
      "environment_id": "environment_id",
      "latest_heartbeat_at": "latest_heartbeat_at",
      "metadata": {
        "foo": "string"
      },
      "secret": "secret",
      "started_at": "started_at",
      "state": "queued",
      "stop_requested_at": "stop_requested_at",
      "stopped_at": "stopped_at",
      "type": "work"
    }
  ],
  "next_page": "next_page"
}
```
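
A minimal sketch of walking every page by feeding `next_page` back in as `page`. It assumes a null `next_page` marks the last page. The function name `list_all_work` and the variable `ENVIRONMENT_KEY` (holding the environment key) are hypothetical, the page size of 100 is arbitrary, and `sed` stands in for a JSON parser.

```bash
# Hypothetical helper: print each page of work items as raw JSON.
list_all_work() {
  local page="" body

  while :; do
    # -G sends the --data-urlencode values as query parameters.
    # ENVIRONMENT_KEY is a placeholder name for the environment key.
    body=$(curl -fsS -G "https://api.anthropic.com/v1/environments/$ENVIRONMENT_ID/work" \
        --data-urlencode "limit=100" \
        ${page:+--data-urlencode "page=$page"} \
        -H 'anthropic-version: 2026-10-21' \
        -H 'anthropic-beta: managed-agents-2026-04-01' \
        -H "Authorization: Bearer $ENVIRONMENT_KEY") || return 1
    printf '%s\n' "$body"

    # Only a string cursor matches, so a null next_page yields an empty value.
    page=$(printf '%s\n' "$body" | sed -n 's/.*"next_page": *"\([^"]*\)".*/\1/p')

    # Assumption: no cursor means there are no more pages.
    [ -n "$page" ] || break
  done
}
```

Because the cursor is opaque, it is URL-encoded and passed through unchanged.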

#### Example (Claude Platform on AWS)

```bash
curl https://aws-external-anthropic.$AWS_REGION.api.aws/v1/environments/$ENVIRONMENT_ID/work \
    -H 'anthropic-version: 2026-10-21' \
    -H 'anthropic-beta: managed-agents-2026-04-01' \
    --aws-sigv4 "aws:amz:$AWS_REGION:aws-external-anthropic" \
    --user "$AWS_ACCESS_KEY_ID:$AWS_SECRET_ACCESS_KEY" \
    -H "x-amz-security-token: $AWS_SESSION_TOKEN" \
    -H "anthropic-workspace-id: $ANTHROPIC_AWS_WORKSPACE_ID"
```

#### Example (Google Cloud, Anthropic managed)

```bash
curl https://claude.googleapis.com/v1/projects/$ANTHROPIC_GOOGLE_CLOUD_PROJECT/locations/global/workspaces/$ANTHROPIC_GOOGLE_CLOUD_WORKSPACE_ID/invoke/v1/environments/$ENVIRONMENT_ID/work \
    -H 'anthropic-version: 2026-10-21' \
    -H 'anthropic-beta: managed-agents-2026-04-01' \
    -H "Authorization: Bearer $(gcloud auth application-default print-access-token)"
```

### Update Work Item

**POST** `/v1/environments/{environment_id}/work/{work_id}`

Update a work item's metadata with merge semantics.

This endpoint accepts a Claude API key. It rejects the environment key and the work item's `secret`. On [Claude Platform on AWS](https://platform.claude.com/docs/en/build-with-claude/claude-platform-on-aws?sdk=http) or [Claude Models on Google Cloud (Anthropic managed)](https://platform.claude.com/docs/en/build-with-claude/claude-models-on-google-cloud/anthropic-managed?sdk=http), use that platform's credentials instead.

#### Path parameters

- `environment_id: string`

- `work_id: string`

#### Headers

- `"anthropic-version": optional string`

  The version of the Claude API you want to use.

  Read more about versioning and our version history [here](https://platform.claude.com/docs/en/api/versioning?sdk=http).

- `"anthropic-beta": optional array of AnthropicBeta`

  Optional header to specify the beta version(s) you want to use.

  - `string`

  - `"computer-use-2024-10-22"`

  - `"computer-use-2025-01-24"`

  - `"output-128k-2025-02-19"`

  - `"mcp-client-2025-04-04"`

  - `"mcp-client-2025-11-20"`

  - `"dev-full-thinking-2025-05-14"`

  - `"interleaved-thinking-2025-05-14"`

  - `"code-execution-2025-05-22"`

  - `"context-1m-2025-08-07"`

  - `"context-management-2025-06-27"`

  - `"model-context-window-exceeded-2025-08-26"`

  - `"fast-mode-2026-02-01"`

  - `"output-300k-2026-03-24"`

  - `"user-profiles-2026-03-24"`

  - `"user-profiles-2026-08-18"`

  - `"user-profiles-2026-09-04"`

  - `"advisor-tool-2026-03-01"`

  - `"managed-agents-2026-04-01"`

  - `"dreaming-2026-04-21"`

  - `"thinking-token-count-2026-05-13"`

  - `"server-side-fallback-2026-06-01"`

  - `"server-side-fallback-2026-07-01"`

  - `"fallback-credit-2026-06-01"`

  - `"fallback-credit-2026-07-01"`

  - `"agent-memory-2026-07-22"`

  - `"mid-conversation-tool-changes-2026-07-01"`

  - `"compact-2026-01-12"`

  - `"computer-use-2025-11-24"`

  - `"mcp-tunnels-2026-06-22"`

  - `"structured-outputs-2025-11-13"`

  - `"task-budgets-2026-03-13"`

  - `"thinking-display-updates-2026-08-18"`

  - `"mid-conversation-output-config-2026-07-01"`

  - `"thinking-binding-controls-2026-08-01"`

  - `"mid-conversation-system-clear-at-2026-08-21"`

  - `"compact-2026-09-04"`

  - `"inline-tools-2026-09-15"`

  - `"mcp-client-2026-09-15"`

  - `"ce-plugins-2026-09-01"`

  - `"spend-limit-reads-2026-09-26"`

  - `"telemetry-destinations-2026-08-11"`

  - `"webhooks-2026-10-07"`

  - `"admin-user-sign-out-2026-10-08"`

  - `"message-threads-2026-08-12"`

  - `"analytics-usage-cost-2026-08-24"`

  - `"experimental-claude-tag-2026-10-21"`

  - `"admin-ip-allowlist-2026-10-22"`

  - `"ce-claude-code-managed-settings-2026-10-06"`

  - `"ce-connectors-2026-09-16"`

  - `"ce-project-tags-2026-10-09"`

  - `"efs-2026-10-01"`

  - `"google-managed-data-controls-2026-09-01"`

  - `"mcp-client-2026-11-21"`

  - `"platform-efs-attestation-2026-11-05"`

  - `"resumption-2026-10-08"`

  - `"thinking-display-titles-2026-12-01"`

  - `"user-profiles-billing-2026-10-01"`

- `"anthropic-workspace-id": optional string`

  Optional header to select the Workspace for this request. The value is a Workspace ID (for example, `wrkspc_011CZkZaBF1tNoB5wlCeusgy`).

  Only needed for credentials that can act on more than one Workspace. A credential that belongs to a specific Workspace may omit it; if sent, it must match that Workspace.

#### Body parameters

- `metadata: map[string]`

  Metadata patch. Set a key to a string to upsert it, or to `null` to delete it. Omit the field to preserve existing metadata.
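
A minimal sketch of the two patch operations: a string value upserts a key and `null` deletes it. The wrapper name `set_work_metadata` and the key `owner` are hypothetical, and the sketch assumes keys and values contain no characters that need JSON escaping.

```bash
# Hypothetical wrapper: upsert KEY when VALUE is given, delete KEY otherwise.
set_work_metadata() {
  local key="$1" json_value="null"

  # Assumption: the key and value need no JSON escaping.
  if [ "$#" -ge 2 ]; then
    json_value="\"$2\""
  fi

  curl "https://api.anthropic.com/v1/environments/$ENVIRONMENT_ID/work/$WORK_ID" \
      -H 'Content-Type: application/json' \
      -H 'anthropic-version: 2026-10-21' \
      -H 'anthropic-beta: managed-agents-2026-04-01' \
      -H "Authorization: Bearer $ANTHROPIC_API_KEY" \
      -d "{\"metadata\": {\"$key\": $json_value}}"
}
```

For example, `set_work_metadata owner team-a` upserts `owner`, and `set_work_metadata owner` deletes it.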

#### Returns

- `BetaSelfHostedWork object`

  Work resource representing a unit of work in a self-hosted environment.

  Work items are queued when sessions are created or when long-dormant sessions
  receive new messages. The environment worker polls for work to execute in a
  self-hosted sandbox.

  - `type: "work"`

    The type of object (always `work`)

    default: work

  - `id: string`

    Work identifier (e.g., `work_...`)

  - `acknowledged_at: string or null`

    RFC 3339 timestamp when the work item was acknowledged and assigned to a self-hosted sandbox

  - `created_at: string`

    RFC 3339 timestamp when the work item was created

  - `data: BetaSessionWorkData`

    The actual work to be performed

    - `type: "session"`

      Type of work data

    - `id: string`

      Session identifier (e.g., `session_...`)

  - `environment_id: string`

    Identifier of the environment this work item belongs to (e.g., `env_...`)

  - `latest_heartbeat_at: string or null`

    RFC 3339 timestamp of the most recent heartbeat

  - `metadata: map[string]`

    User-provided metadata key-value pairs associated with this work item

  - `secret: string or null`

    Credential payload used by the environment worker to execute this work item. May be populated when polling for work; null on all other retrieval paths.

  - `started_at: string or null`

    RFC 3339 timestamp when work execution started

  - `state: "queued" or "starting" or "active" or 2 more`

    Current state of the work item

    - `"queued"`

    - `"starting"`

    - `"active"`

    - `"stopping"`

    - `"stopped"`

  - `stop_requested_at: string or null`

    RFC 3339 timestamp when a stop was requested

  - `stopped_at: string or null`

    RFC 3339 timestamp when work execution stopped

#### Errors

Any method can also return the general [HTTP errors](https://platform.claude.com/docs/en/api/errors?sdk=http).

Each code below is the value of `error.details.error_code` in the response body.

- `claude_code_key_creator_not_member` (HTTP status 400)

  The API key belongs to the Claude Code workspace, and the user who created it is no longer a member of the organization or of that workspace.

- `invalid_metadata` (HTTP status 400)

  `metadata` has too many keys, a key or value that is too long, or a reserved key. The message names each problem.

- `organization_on_hold` (HTTP status 400)

  Anthropic has disabled the organization for trust and safety reasons. An organization disabled for any other reason, such as billing, does not get this code. `appeal_url`, when present, is where the organization can appeal.
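
All three codes share HTTP status 400, so a client has to branch on the error code rather than the status. A sketch under assumptions: `describe_update_error` and its messages are hypothetical, the sample body is trimmed, and `appeal_url` is matched anywhere in the body with `sed` instead of a JSON parser.

```bash
# Hypothetical helper: turn an error body into a one-line hint.
describe_update_error() {
  local body="$1" code appeal

  # Simple text matches; each is empty when the field is absent.
  code=$(printf '%s\n' "$body" | sed -n 's/.*"error_code": *"\([^"]*\)".*/\1/p')
  appeal=$(printf '%s\n' "$body" | sed -n 's/.*"appeal_url": *"\([^"]*\)".*/\1/p')

  case "$code" in
    claude_code_key_creator_not_member) echo "key creator is no longer a member" ;;
    invalid_metadata) echo "fix the metadata named in the error message" ;;
    # Append the appeal link only when the response includes one.
    organization_on_hold) echo "organization on hold${appeal:+, appeal at $appeal}" ;;
    *) echo "general HTTP error" ;;
  esac
}

# Trimmed, illustrative error body.
describe_update_error '{"error": {"details": {"error_code": "invalid_metadata"}}}'
```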

#### Example

```bash
curl https://api.anthropic.com/v1/environments/$ENVIRONMENT_ID/work/$WORK_ID \
    -H 'Content-Type: application/json' \
    -H 'anthropic-version: 2026-10-21' \
    -H 'anthropic-beta: managed-agents-2026-04-01' \
    -H "Authorization: Bearer $ANTHROPIC_API_KEY" \
    -d '{
          "metadata": {
            "foo": "string"
          }
        }'
```

##### Response (200)

```json
{
  "id": "id",
  "acknowledged_at": "acknowledged_at",
  "created_at": "created_at",
  "data": {
    "id": "id",
    "type": "session"
  },
  "environment_id": "environment_id",
  "latest_heartbeat_at": "latest_heartbeat_at",
  "metadata": {
    "foo": "string"
  },
  "secret": "secret",
  "started_at": "started_at",
  "state": "queued",
  "stop_requested_at": "stop_requested_at",
  "stopped_at": "stopped_at",
  "type": "work"
}
```

#### Example (Claude Platform on AWS)

```bash
curl https://aws-external-anthropic.$AWS_REGION.api.aws/v1/environments/$ENVIRONMENT_ID/work/$WORK_ID \
    -H 'Content-Type: application/json' \
    -H 'anthropic-version: 2026-10-21' \
    -H 'anthropic-beta: managed-agents-2026-04-01' \
    --aws-sigv4 "aws:amz:$AWS_REGION:aws-external-anthropic" \
    --user "$AWS_ACCESS_KEY_ID:$AWS_SECRET_ACCESS_KEY" \
    -H "x-amz-security-token: $AWS_SESSION_TOKEN" \
    -H "anthropic-workspace-id: $ANTHROPIC_AWS_WORKSPACE_ID" \
    -d '{
          "metadata": {
            "foo": "string"
          }
        }'
```

#### Example (Google Cloud, Anthropic managed)

```bash
curl https://claude.googleapis.com/v1/projects/$ANTHROPIC_GOOGLE_CLOUD_PROJECT/locations/global/workspaces/$ANTHROPIC_GOOGLE_CLOUD_WORKSPACE_ID/invoke/v1/environments/$ENVIRONMENT_ID/work/$WORK_ID \
    -H 'Content-Type: application/json' \
    -H 'anthropic-version: 2026-10-21' \
    -H 'anthropic-beta: managed-agents-2026-04-01' \
    -H "Authorization: Bearer $(gcloud auth application-default print-access-token)" \
    -d '{
          "metadata": {
            "foo": "string"
          }
        }'
```

### Get Queue Statistics

**GET** `/v1/environments/{environment_id}/work/stats`

Get statistics about the work queue for an environment.

#### Path parameters

- `environment_id: string`

#### Headers

- `"anthropic-version": optional string`

  The version of the Claude API you want to use.

  Read more about versioning and our version history [here](https://platform.claude.com/docs/en/api/versioning?sdk=http).

- `"anthropic-beta": optional array of AnthropicBeta`

  Optional header to specify the beta version(s) you want to use.

  - `string`

  - `"computer-use-2024-10-22"`

  - `"computer-use-2025-01-24"`

  - `"output-128k-2025-02-19"`

  - `"mcp-client-2025-04-04"`

  - `"mcp-client-2025-11-20"`

  - `"dev-full-thinking-2025-05-14"`

  - `"interleaved-thinking-2025-05-14"`

  - `"code-execution-2025-05-22"`

  - `"context-1m-2025-08-07"`

  - `"context-management-2025-06-27"`

  - `"model-context-window-exceeded-2025-08-26"`

  - `"fast-mode-2026-02-01"`

  - `"output-300k-2026-03-24"`

  - `"user-profiles-2026-03-24"`

  - `"user-profiles-2026-08-18"`

  - `"user-profiles-2026-09-04"`

  - `"advisor-tool-2026-03-01"`

  - `"managed-agents-2026-04-01"`

  - `"dreaming-2026-04-21"`

  - `"thinking-token-count-2026-05-13"`

  - `"server-side-fallback-2026-06-01"`

  - `"server-side-fallback-2026-07-01"`

  - `"fallback-credit-2026-06-01"`

  - `"fallback-credit-2026-07-01"`

  - `"agent-memory-2026-07-22"`

  - `"mid-conversation-tool-changes-2026-07-01"`

  - `"compact-2026-01-12"`

  - `"computer-use-2025-11-24"`

  - `"mcp-tunnels-2026-06-22"`

  - `"structured-outputs-2025-11-13"`

  - `"task-budgets-2026-03-13"`

  - `"thinking-display-updates-2026-08-18"`

  - `"mid-conversation-output-config-2026-07-01"`

  - `"thinking-binding-controls-2026-08-01"`

  - `"mid-conversation-system-clear-at-2026-08-21"`

  - `"compact-2026-09-04"`

  - `"inline-tools-2026-09-15"`

  - `"mcp-client-2026-09-15"`

  - `"ce-plugins-2026-09-01"`

  - `"spend-limit-reads-2026-09-26"`

  - `"telemetry-destinations-2026-08-11"`

  - `"webhooks-2026-10-07"`

  - `"admin-user-sign-out-2026-10-08"`

  - `"message-threads-2026-08-12"`

  - `"analytics-usage-cost-2026-08-24"`

  - `"experimental-claude-tag-2026-10-21"`

  - `"admin-ip-allowlist-2026-10-22"`

  - `"ce-claude-code-managed-settings-2026-10-06"`

  - `"ce-connectors-2026-09-16"`

  - `"ce-project-tags-2026-10-09"`

  - `"efs-2026-10-01"`

  - `"google-managed-data-controls-2026-09-01"`

  - `"mcp-client-2026-11-21"`

  - `"platform-efs-attestation-2026-11-05"`

  - `"resumption-2026-10-08"`

  - `"thinking-display-titles-2026-12-01"`

  - `"user-profiles-billing-2026-10-01"`

- `"anthropic-workspace-id": optional string`

  Optional header to select the Workspace for this request. The value is a Workspace ID (for example, `wrkspc_011CZkZaBF1tNoB5wlCeusgy`).

  Only needed for credentials that can act on more than one Workspace. A credential that belongs to a specific Workspace may omit it; if sent, it must match that Workspace.
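
A minimal sketch that sends this header only when a Workspace is selected. The function name `get_queue_stats` and the variable `WORKSPACE_ID` are hypothetical.

```bash
# Hypothetical wrapper: WORKSPACE_ID is a placeholder for an optional Workspace ID.
get_queue_stats() {
  # The ${var:+...} expansion adds the header only when WORKSPACE_ID is non-empty.
  curl "https://api.anthropic.com/v1/environments/$ENVIRONMENT_ID/work/stats" \
      -H 'anthropic-version: 2026-10-21' \
      -H 'anthropic-beta: managed-agents-2026-04-01' \
      ${WORKSPACE_ID:+-H "anthropic-workspace-id: $WORKSPACE_ID"} \
      -H "Authorization: Bearer $ANTHROPIC_API_KEY"
}
```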

#### Returns

- `BetaSelfHostedWorkQueueStats object`

  Statistics about the work queue for an environment.

  - `type: "work_queue_stats"`

    The type of object

    default: work_queue_stats

  - `depth: number`

    Number of work items waiting to be picked up

  - `oldest_queued_at: string or null`

    RFC 3339 timestamp of the oldest item in the work stream (queued or pending), or null if the stream is empty

  - `pending: number`

    Number of work items that have been polled but not yet acknowledged

    default: 0

  - `workers_polling: number or null`

    Number of workers that have polled for work in the last 30 seconds. Requires `worker_id` to be sent with poll requests.
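
One possible way to read `depth` together with `workers_polling` for monitoring. The helper name `queue_health` and its labels are hypothetical.

```bash
# Hypothetical helper: summarize queue health from depth and workers_polling.
queue_health() {
  local depth="$1" workers_polling="$2"

  if [ "$depth" -eq 0 ]; then
    echo "no backlog"
  elif [ "$workers_polling" = "null" ]; then
    # workers_polling can be null, so handle that before the numeric comparison.
    echo "backlog, workers_polling is null"
  elif [ "$workers_polling" -eq 0 ]; then
    # Items are waiting and no worker was counted polling in the last 30 seconds.
    echo "stalled"
  else
    echo "backlog"
  fi
}

queue_health 5 0   # prints "stalled"
```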

#### Errors

Any method can also return the general [HTTP errors](https://platform.claude.com/docs/en/api/errors?sdk=http).

Each code below is the value of `error.details.error_code` in the response body.

- `claude_code_key_creator_not_member` (HTTP status 400)

  The API key belongs to the Claude Code workspace, and the user who created it is no longer a member of the organization or of that workspace.

- `organization_on_hold` (HTTP status 400)

  Anthropic has disabled the organization for trust and safety reasons. An organization disabled for any other reason, such as billing, does not get this code. `appeal_url`, when present, is where the organization can appeal.

#### Example

```bash
curl https://api.anthropic.com/v1/environments/$ENVIRONMENT_ID/work/stats \
    -H 'anthropic-version: 2026-10-21' \
    -H 'anthropic-beta: managed-agents-2026-04-01' \
    -H "Authorization: Bearer $ANTHROPIC_API_KEY"
```

##### Response (200)

```json
{
  "depth": 0,
  "oldest_queued_at": "oldest_queued_at",
  "pending": 0,
  "type": "work_queue_stats",
  "workers_polling": 0
}
```

#### Example (Claude Platform on AWS)

```bash
curl https://aws-external-anthropic.$AWS_REGION.api.aws/v1/environments/$ENVIRONMENT_ID/work/stats \
    -H 'anthropic-version: 2026-10-21' \
    -H 'anthropic-beta: managed-agents-2026-04-01' \
    --aws-sigv4 "aws:amz:$AWS_REGION:aws-external-anthropic" \
    --user "$AWS_ACCESS_KEY_ID:$AWS_SECRET_ACCESS_KEY" \
    -H "x-amz-security-token: $AWS_SESSION_TOKEN" \
    -H "anthropic-workspace-id: $ANTHROPIC_AWS_WORKSPACE_ID"
```

#### Example (Google Cloud, Anthropic managed)

```bash
curl https://claude.googleapis.com/v1/projects/$ANTHROPIC_GOOGLE_CLOUD_PROJECT/locations/global/workspaces/$ANTHROPIC_GOOGLE_CLOUD_WORKSPACE_ID/invoke/v1/environments/$ENVIRONMENT_ID/work/stats \
    -H 'anthropic-version: 2026-10-21' \
    -H 'anthropic-beta: managed-agents-2026-04-01' \
    -H "Authorization: Bearer $(gcloud auth application-default print-access-token)"
```