---
title: External Keys
url: https://platform.claude.com/docs/en/api/beta/organization/external_keys
---

# External Keys

## Create External Key

**POST** `/v1/organizations/external_keys`

Create an external key config owned by the caller's organization.

### Headers

- `"anthropic-version": optional string`

  The version of the Claude API you want to use.

  Read more about [versioning and our version history](https://platform.claude.com/docs/en/api/versioning?sdk=http).

### Body parameters

- `provider_config: BetaAWSExternalKeyConfig or BetaGCPExternalKeyConfig or BetaAzureExternalKeyConfigParam`

  The KMS provider and the identifiers needed to locate and authenticate to the key.

  - `BetaAWSExternalKeyConfig object`

    - `type: "aws"`

    - `kms_arn: string`

      Full ARN of the AWS KMS key. On Claude Platform on AWS, alias ARNs are rejected, and your organization's own key must be a single-Region key.

      maxLength: 2048

    - `region: optional string or null`

      AWS region. Derived from `kms_arn` if omitted.

    - `role_arn: optional string or null`

      **Deprecated**: Leave this field out.

      IAM role ARN. This field is ignored.

  - `BetaGCPExternalKeyConfig object`

    - `type: "gcp"`

    - `key_name: string`

      Full resource name of the Cloud KMS key.

  - `BetaAzureExternalKeyConfigParam object`

    Azure Key Vault provider configuration.

    - `type: "azure"`

    - `key_name: string`

      Name of the key within the vault.

    - `tenant_id: string`

      Azure AD tenant ID.

    - `vault_uri: string`

      Key Vault data-plane URI: `https://{vault-name}.vault.azure.net` or `https://{hsm-name}.managedhsm.azure.net`.

    - `client_id: optional string or null`

      Azure AD application (client) ID. Omit to use Anthropic's multitenant app. Provide only if using a single-tenant app registration in the customer's directory.

- `display_name: optional string or null`

  Human-friendly display name.

  minLength: 1, maxLength: 255

- `geo: optional "us"`

  Data residency geo. Only `us` is supported.

- `user_profile_id: optional string or null`

  ID of a user profile to bind the key to. A user profile represents one of your customers, so bind each customer's key to that customer's user profile. Omit this field only for your organization's own key, never for a customer's. A bound key can only be attached to a Workspace that has the same user profile, and an unbound key can't be attached to a Workspace that has a user profile. The binding is fixed at creation: you can't change it or add one later.
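
The `gcp` and `azure` variants of `provider_config` take different fields. The following is a minimal sketch of a request body for each. The helper names `gcp_key_body` and `azure_key_body` and all argument values are hypothetical, and the values are assumed to contain no characters that need JSON escaping.

```bash
# Hypothetical helper: print a create body for a Cloud KMS key.
# $1 = full resource name of the key
gcp_key_body() {
  printf '{"provider_config": {"type": "gcp", "key_name": "%s"}, "geo": "us"}\n' "$1"
}

# Hypothetical helper: print a create body for an Azure Key Vault key.
# $1 = vault URI, $2 = key name, $3 = tenant ID
# client_id is left out, which selects Anthropic's multitenant app.
azure_key_body() {
  printf '{"provider_config": {"type": "azure", "vault_uri": "%s", "key_name": "%s", "tenant_id": "%s"}, "geo": "us"}\n' "$1" "$2" "$3"
}

# Placeholder values (assumptions); substitute your own.
gcp_key_body "projects/my-project/locations/us/keyRings/my-ring/cryptoKeys/my-key"
azure_key_body "https://my-vault.vault.azure.net" "my-key" "00000000-0000-0000-0000-000000000000"
```

Either body can be passed to curl as `-d "$(gcp_key_body "$KEY_NAME")"`. Both omit `user_profile_id`, so as written they suit only your organization's own key.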

### Returns

- `BetaExternalKey object`

  Customer-managed encryption key (CMEK) config belonging to the caller's organization.

  Configs are organization-scoped. Workspaces attach to a config; once any
  workspace references it, the provider fields become effectively immutable,
  because existing encrypted data needs the config for decryption.

  - `type: "external_key"`

    default: external_key

  - `id: string`

    Identifier of the external key config: a tagged ID prefixed `ekey_`, or, on Claude Platform on AWS, an AWS KMS key's ARN.

  - `attachment: BetaExternalKeyAttachedAttachment or BetaExternalKeyUnattachedAttachment`

    Whether any workspace uses this config to encrypt its data. Live and archived workspaces count (an archived workspace's data remains encrypted under the config); deleted workspaces do not. Only an `attached` config is used by the encryption path; an `unattached` config is inert and can be deleted.

    - `BetaExternalKeyAttachedAttachment object`

      - `type: "attached"`

        default: attached

    - `BetaExternalKeyUnattachedAttachment object`

      - `type: "unattached"`

        default: unattached

  - `created_at: string`

    format: date-time

  - `display_name: string or null`

    Human-friendly display name. Null if none was set.

  - `geo: string`

    Data residency geo. Selects the region this key is used in.

  - `provider_config: BetaAWSExternalKeyConfig or BetaGCPExternalKeyConfig or BetaAzureExternalKeyConfig`

    The KMS provider and the identifiers needed to locate and authenticate to the key.

    - `BetaAWSExternalKeyConfig object`

      - `type: "aws"`

      - `kms_arn: string`

        Full ARN of the AWS KMS key. On Claude Platform on AWS, alias ARNs are rejected, and your organization's own key must be a single-Region key.

        maxLength: 2048

      - `region: optional string or null`

        AWS region. Derived from `kms_arn` if omitted.

      - `role_arn: optional string or null`

        **Deprecated**: Leave this field out.

        IAM role ARN. This field is ignored.

    - `BetaGCPExternalKeyConfig object`

      - `type: "gcp"`

      - `key_name: string`

        Full resource name of the Cloud KMS key.

    - `BetaAzureExternalKeyConfig object`

      - `type: "azure"`

      - `key_name: string`

        Name of the key within the vault.

      - `tenant_id: string`

        Azure AD tenant ID.

      - `vault_uri: string`

        Key Vault data-plane URI: `https://{vault-name}.vault.azure.net` or `https://{hsm-name}.managedhsm.azure.net`.

      - `client_id: optional string or null`

        Azure AD application (client) ID. Omit to use Anthropic's multitenant app. Provide only if using a single-tenant app registration in the customer's directory.

  - `updated_at: string`

    format: date-time

  - `user_profile_id: string or null`

    ID of the user profile the key is bound to, or null if the key is not bound to one. A key bound to a user profile can only be attached to a Workspace that has the same user profile. A key that isn't bound can only be attached to a Workspace that has no user profile.
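
Taken together, the two `user_profile_id` rules reduce to an equality check: the key's user profile must match the Workspace's, with "none" matching only "none". A small sketch of that rule follows. The `can_attach` helper and the profile IDs are hypothetical, and an empty string stands in for null.

```bash
# Hypothetical helper: succeed if the user profile rule allows the attachment.
# $1 = the key's user_profile_id, $2 = the Workspace's user profile ID
# Assumption: an empty string represents null (no user profile).
can_attach() {
  [ "$1" = "$2" ]
}

can_attach "uprof_a" "uprof_a" && echo "same profile: allowed"
can_attach "" ""               && echo "both unbound: allowed"
can_attach "uprof_a" "uprof_b" || echo "different profiles: rejected"
can_attach "" "uprof_a"        || echo "unbound key, profiled Workspace: rejected"
```

This models only the user profile constraint; the server may apply other checks.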

### Errors

Any method can also return the general [HTTP errors](https://platform.claude.com/docs/en/api/errors?sdk=http).

Each code below is the value of `error.details.error_code` in the response body.

- `user_profile_not_found` (HTTP status 400)

  The request depends on a user profile that does not exist in the organization or is no longer active. The request either names this user profile by ID, or names a resource, such as an External Key, that is bound to it.

- `sandbox_egress_restricted` (HTTP status 403)

  The request came from a Claude sandbox with restricted network access, and such sandboxes are not allowed to make this request. Send it from outside the sandbox, or from a sandbox with unrestricted network access.
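
A script can branch on `error.details.error_code` to decide what to do next. One way to do that is sketched here. The `explain_error` helper is hypothetical, the sample body is trimmed to the one field it reads, and the `sed` match assumes `error_code` appears once in the body.

```bash
# Hypothetical helper: read an error body on stdin and print a next step.
explain_error() {
  # Simple text match (assumption: error_code occurs once in the body).
  code=$(sed -n 's/.*"error_code"[[:space:]]*:[[:space:]]*"\([^"]*\)".*/\1/p')
  case "$code" in
    user_profile_not_found)    echo "check that the user profile exists and is active" ;;
    sandbox_egress_restricted) echo "resend from outside the restricted sandbox" ;;
    *)                         echo "unhandled error code: ${code:-none}" ;;
  esac
}

# Trimmed sample body; a real response likely carries more fields.
echo '{"error": {"details": {"error_code": "user_profile_not_found"}}}' | explain_error
```

A JSON-aware tool such as `jq` is more robust than `sed` if it is available.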

### Example

```bash
curl https://api.anthropic.com/v1/organizations/external_keys \
    -H 'Content-Type: application/json' \
    -H 'anthropic-version: 2026-10-21' \
    -H "Authorization: Bearer $ANTHROPIC_API_KEY" \
    -d '{
          "provider_config": {
            "kms_arn": "arn:aws:kms:us-east-1:111122223333:key/abcd1234-5678-90ab-cdef-000011112222",
            "type": "aws"
          },
          "display_name": "prod-us-key",
          "user_profile_id": "uprof_01SDCCSbTxrXDpWc1phhtcfK"
        }'
```

#### Response (200)

```json
{
  "id": "ekey_01SDCCSbTxrXDpWc1phhtcfK",
  "attachment": {
    "type": "attached"
  },
  "created_at": "2024-10-30T23:58:27.427722Z",
  "display_name": "prod-us-key",
  "geo": "us",
  "provider_config": {
    "kms_arn": "arn:aws:kms:us-east-1:111122223333:key/abcd1234-5678-90ab-cdef-000011112222",
    "type": "aws",
    "region": "us-east-1",
    "role_arn": "arn:aws:iam::111122223333:role/anthropic-cmek"
  },
  "type": "external_key",
  "updated_at": "2024-10-30T23:58:27.427722Z",
  "user_profile_id": "uprof_01SDCCSbTxrXDpWc1phhtcfK"
}
```

### Example (Claude Platform on AWS)

```bash
curl https://aws-external-anthropic.$AWS_REGION.api.aws/v1/organizations/external_keys \
    -H 'Content-Type: application/json' \
    -H 'anthropic-version: 2026-10-21' \
    --aws-sigv4 "aws:amz:$AWS_REGION:aws-external-anthropic" \
    --user "$AWS_ACCESS_KEY_ID:$AWS_SECRET_ACCESS_KEY" \
    -H "x-amz-security-token: $AWS_SESSION_TOKEN" \
    -H "anthropic-workspace-id: $ANTHROPIC_AWS_WORKSPACE_ID" \
    -d '{
          "provider_config": {
            "kms_arn": "arn:aws:kms:us-east-1:111122223333:key/abcd1234-5678-90ab-cdef-000011112222",
            "type": "aws"
          },
          "user_profile_id": "uprof_01SDCCSbTxrXDpWc1phhtcfK"
        }'
```

### Example (Google Cloud, Anthropic managed)

```bash
curl https://claude.googleapis.com/v1/projects/$ANTHROPIC_GOOGLE_CLOUD_PROJECT/locations/global/claudeOrganization/invoke/v1/organizations/external_keys \
    -H 'Content-Type: application/json' \
    -H 'anthropic-version: 2026-10-21' \
    -H "Authorization: Bearer $(gcloud auth application-default print-access-token)" \
    -d '{
          "provider_config": {
            "kms_arn": "arn:aws:kms:us-east-1:111122223333:key/abcd1234-5678-90ab-cdef-000011112222",
            "type": "aws"
          },
          "user_profile_id": "uprof_01SDCCSbTxrXDpWc1phhtcfK"
        }'
```

## List External Keys

**GET** `/v1/organizations/external_keys`

List external key configs in the caller's organization.

Results are ordered by creation time (newest first). Use the
`next_page` cursor from the response to fetch subsequent pages.

### Query parameters

- `limit: optional number`

  Number of results per page.

  default: 20, minimum: 1, maximum: 100

- `page: optional string`

  Opaque cursor from a previous response's `next_page`.

### Headers

- `"anthropic-version": optional string`

  The version of the Claude API you want to use.

  Read more about [versioning and our version history](https://platform.claude.com/docs/en/api/versioning?sdk=http).

### Returns

- `data: array of BetaExternalKey`

  - `type: "external_key"`

    default: external_key

  - `id: string`

    Identifier of the external key config: a tagged ID prefixed `ekey_`, or, on Claude Platform on AWS, an AWS KMS key's ARN.

  - `attachment: BetaExternalKeyAttachedAttachment or BetaExternalKeyUnattachedAttachment`

    Whether any workspace uses this config to encrypt its data. Live and archived workspaces count (an archived workspace's data remains encrypted under the config); deleted workspaces do not. Only an `attached` config is used by the encryption path; an `unattached` config is inert and can be deleted.

    - `BetaExternalKeyAttachedAttachment object`

      - `type: "attached"`

        default: attached

    - `BetaExternalKeyUnattachedAttachment object`

      - `type: "unattached"`

        default: unattached

  - `created_at: string`

    format: date-time

  - `display_name: string or null`

    Human-friendly display name. Null if none was set.

  - `geo: string`

    Data residency geo. Selects the region this key is used in.

  - `provider_config: BetaAWSExternalKeyConfig or BetaGCPExternalKeyConfig or BetaAzureExternalKeyConfig`

    The KMS provider and the identifiers needed to locate and authenticate to the key.

    - `BetaAWSExternalKeyConfig object`

      - `type: "aws"`

      - `kms_arn: string`

        Full ARN of the AWS KMS key. On Claude Platform on AWS, alias ARNs are rejected, and your organization's own key must be a single-Region key.

        maxLength: 2048

      - `region: optional string or null`

        AWS region. Derived from `kms_arn` if omitted.

      - `role_arn: optional string or null`

        **Deprecated**: Leave this field out.

        IAM role ARN. This field is ignored.

    - `BetaGCPExternalKeyConfig object`

      - `type: "gcp"`

      - `key_name: string`

        Full resource name of the Cloud KMS key.

    - `BetaAzureExternalKeyConfig object`

      - `type: "azure"`

      - `key_name: string`

        Name of the key within the vault.

      - `tenant_id: string`

        Azure AD tenant ID.

      - `vault_uri: string`

        Key Vault data-plane URI: `https://{vault-name}.vault.azure.net` or `https://{hsm-name}.managedhsm.azure.net`.

      - `client_id: optional string or null`

        Azure AD application (client) ID. Omit to use Anthropic's multitenant app. Provide only if using a single-tenant app registration in the customer's directory.

  - `updated_at: string`

    format: date-time

  - `user_profile_id: string or null`

    ID of the user profile the key is bound to, or null if the key is not bound to one. A key bound to a user profile can only be attached to a Workspace that has the same user profile. A key that isn't bound can only be attached to a Workspace that has no user profile.

- `next_page: string or null`

  Opaque cursor for the next page, or null if no more results. Pass as `?page=` to fetch the next page.
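
To fetch every config, feed each response's `next_page` back in as `page` until it is null. A minimal sketch of that loop follows. The `list_all_external_keys` name is hypothetical, and the `sed` extraction assumes the cursor contains no double quotes.

```bash
# Hypothetical helper: print each page of results until next_page is null.
list_all_external_keys() {
  page=""
  while :; do
    # -G sends the --data-urlencode pairs as query parameters.
    # The page parameter is added only when a cursor is set.
    body=$(curl -sS --fail -G https://api.anthropic.com/v1/organizations/external_keys \
        -H 'anthropic-version: 2026-10-21' \
        -H "Authorization: Bearer $ANTHROPIC_API_KEY" \
        --data-urlencode "limit=100" \
        ${page:+--data-urlencode "page=$page"}) || return 1
    printf '%s\n' "$body"

    # A null next_page does not match the quoted pattern, leaving page empty.
    page=$(printf '%s\n' "$body" |
        sed -n 's/.*"next_page"[[:space:]]*:[[:space:]]*"\([^"]*\)".*/\1/p')
    [ -n "$page" ] || break
  done
}
```

Because the cursor is opaque, the sketch URL-encodes it rather than appending it to the URL directly.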

### Example

```bash
curl https://api.anthropic.com/v1/organizations/external_keys \
    -H 'anthropic-version: 2026-10-21' \
    -H "Authorization: Bearer $ANTHROPIC_API_KEY"
```

#### Response (200)

```json
{
  "data": [
    {
      "id": "ekey_01SDCCSbTxrXDpWc1phhtcfK",
      "attachment": {
        "type": "attached"
      },
      "created_at": "2024-10-30T23:58:27.427722Z",
      "display_name": "prod-us-key",
      "geo": "us",
      "provider_config": {
        "kms_arn": "arn:aws:kms:us-east-1:111122223333:key/abcd1234-5678-90ab-cdef-000011112222",
        "type": "aws",
        "region": "us-east-1",
        "role_arn": "arn:aws:iam::111122223333:role/anthropic-cmek"
      },
      "type": "external_key",
      "updated_at": "2024-10-30T23:58:27.427722Z",
      "user_profile_id": "uprof_01SDCCSbTxrXDpWc1phhtcfK"
    }
  ],
  "next_page": "next_page"
}
```

### Example (Claude Platform on AWS)

```bash
curl https://aws-external-anthropic.$AWS_REGION.api.aws/v1/organizations/external_keys \
    -H 'anthropic-version: 2026-10-21' \
    --aws-sigv4 "aws:amz:$AWS_REGION:aws-external-anthropic" \
    --user "$AWS_ACCESS_KEY_ID:$AWS_SECRET_ACCESS_KEY" \
    -H "x-amz-security-token: $AWS_SESSION_TOKEN" \
    -H "anthropic-workspace-id: $ANTHROPIC_AWS_WORKSPACE_ID"
```

### Example (Google Cloud, Anthropic managed)

```bash
curl https://claude.googleapis.com/v1/projects/$ANTHROPIC_GOOGLE_CLOUD_PROJECT/locations/global/claudeOrganization/invoke/v1/organizations/external_keys \
    -H 'anthropic-version: 2026-10-21' \
    -H "Authorization: Bearer $(gcloud auth application-default print-access-token)"
```

## Get External Key

**GET** `/v1/organizations/external_keys/{external_key_id}`

Retrieve a single external key config in the caller's organization by ID.

### Path parameters

- `external_key_id: string`

  ID of the External Key.

  maxLength: 2048

### Headers

- `"anthropic-version": optional string`

  The version of the Claude API you want to use.

  Read more about [versioning and our version history](https://platform.claude.com/docs/en/api/versioning?sdk=http).

### Returns

- `BetaExternalKey object`

  Customer-managed encryption key (CMEK) config belonging to the caller's organization.

  Configs are organization-scoped. Workspaces attach to a config; once any
  workspace references it, the provider fields become effectively immutable,
  because existing encrypted data needs the config for decryption.

  - `type: "external_key"`

    default: external_key

  - `id: string`

    Identifier of the external key config: a tagged ID prefixed `ekey_`, or, on Claude Platform on AWS, an AWS KMS key's ARN.

  - `attachment: BetaExternalKeyAttachedAttachment or BetaExternalKeyUnattachedAttachment`

    Whether any workspace uses this config to encrypt its data. Live and archived workspaces count (an archived workspace's data remains encrypted under the config); deleted workspaces do not. Only an `attached` config is used by the encryption path; an `unattached` config is inert and can be deleted.

    - `BetaExternalKeyAttachedAttachment object`

      - `type: "attached"`

        default: attached

    - `BetaExternalKeyUnattachedAttachment object`

      - `type: "unattached"`

        default: unattached

  - `created_at: string`

    format: date-time

  - `display_name: string or null`

    Human-friendly display name. Null if none was set.

  - `geo: string`

    Data residency geo. Selects the region this key is used in.

  - `provider_config: BetaAWSExternalKeyConfig or BetaGCPExternalKeyConfig or BetaAzureExternalKeyConfig`

    The KMS provider and the identifiers needed to locate and authenticate to the key.

    - `BetaAWSExternalKeyConfig object`

      - `type: "aws"`

      - `kms_arn: string`

        Full ARN of the AWS KMS key. On Claude Platform on AWS, alias ARNs are rejected, and your organization's own key must be a single-Region key.

        maxLength: 2048

      - `region: optional string or null`

        AWS region. Derived from `kms_arn` if omitted.

      - `role_arn: optional string or null`

        **Deprecated**: Leave this field out.

        IAM role ARN. This field is ignored.

    - `BetaGCPExternalKeyConfig object`

      - `type: "gcp"`

      - `key_name: string`

        Full resource name of the Cloud KMS key.

    - `BetaAzureExternalKeyConfig object`

      - `type: "azure"`

      - `key_name: string`

        Name of the key within the vault.

      - `tenant_id: string`

        Azure AD tenant ID.

      - `vault_uri: string`

        Key Vault data-plane URI: `https://{vault-name}.vault.azure.net` or `https://{hsm-name}.managedhsm.azure.net`.

      - `client_id: optional string or null`

        Azure AD application (client) ID. Omit to use Anthropic's multitenant app. Provide only if using a single-tenant app registration in the customer's directory.

  - `updated_at: string`

    format: date-time

  - `user_profile_id: string or null`

    ID of the user profile the key is bound to, or null if the key is not bound to one. A key bound to a user profile can only be attached to a Workspace that has the same user profile. A key that isn't bound can only be attached to a Workspace that has no user profile.

### Example

```bash
curl https://api.anthropic.com/v1/organizations/external_keys/$EXTERNAL_KEY_ID \
    -H 'anthropic-version: 2026-10-21' \
    -H "Authorization: Bearer $ANTHROPIC_API_KEY"
```

#### Response (200)

```json
{
  "id": "ekey_01SDCCSbTxrXDpWc1phhtcfK",
  "attachment": {
    "type": "attached"
  },
  "created_at": "2024-10-30T23:58:27.427722Z",
  "display_name": "prod-us-key",
  "geo": "us",
  "provider_config": {
    "kms_arn": "arn:aws:kms:us-east-1:111122223333:key/abcd1234-5678-90ab-cdef-000011112222",
    "type": "aws",
    "region": "us-east-1",
    "role_arn": "arn:aws:iam::111122223333:role/anthropic-cmek"
  },
  "type": "external_key",
  "updated_at": "2024-10-30T23:58:27.427722Z",
  "user_profile_id": "uprof_01SDCCSbTxrXDpWc1phhtcfK"
}
```

### Example (Claude Platform on AWS)

```bash
curl https://aws-external-anthropic.$AWS_REGION.api.aws/v1/organizations/external_keys/$EXTERNAL_KEY_ID \
    -H 'anthropic-version: 2026-10-21' \
    --aws-sigv4 "aws:amz:$AWS_REGION:aws-external-anthropic" \
    --user "$AWS_ACCESS_KEY_ID:$AWS_SECRET_ACCESS_KEY" \
    -H "x-amz-security-token: $AWS_SESSION_TOKEN" \
    -H "anthropic-workspace-id: $ANTHROPIC_AWS_WORKSPACE_ID"
```

### Example (Google Cloud, Anthropic managed)

```bash
curl https://claude.googleapis.com/v1/projects/$ANTHROPIC_GOOGLE_CLOUD_PROJECT/locations/global/claudeOrganization/invoke/v1/organizations/external_keys/$EXTERNAL_KEY_ID \
    -H 'anthropic-version: 2026-10-21' \
    -H "Authorization: Bearer $(gcloud auth application-default print-access-token)"
```

## Update External Key

**POST** `/v1/organizations/external_keys/{external_key_id}`

Partially update an external key config. Omitted fields are left unchanged.

`display_name` is always editable. `geo` and `provider_config` cannot
be changed once any workspace references this config, and a Google Cloud
key's provider and `key_name` cannot be changed at all.
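
These rules can be written as a client-side pre-check. The sketch uses a hypothetical `can_update` helper and assumes that an `attachment.type` of `attached` means a workspace references the config. Since a `gcp` config consists only of `type` and `key_name`, it treats that whole `provider_config` as fixed.

```bash
# Hypothetical helper: succeed if the field looks editable.
# $1 = field, $2 = attachment.type, $3 = current provider_config.type
# Assumption: "attached" means some workspace references the config.
can_update() {
  case "$1" in
    display_name)    return 0 ;;
    geo)             [ "$2" = "unattached" ] ;;
    provider_config) [ "$2" = "unattached" ] && [ "$3" != "gcp" ] ;;
    *)               return 1 ;;  # not an updatable field
  esac
}

can_update display_name attached aws      && echo "display_name: editable"
can_update provider_config unattached gcp || echo "gcp provider_config: fixed"
```

The server remains the authority; for example, this check does not account for `external_key_in_workspace_policy`.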

### Path parameters

- `external_key_id: string`

  ID of the External Key.

  maxLength: 2048

### Headers

- `"anthropic-version": optional string`

  The version of the Claude API you want to use.

  Read more about [versioning and our version history](https://platform.claude.com/docs/en/api/versioning?sdk=http).

### Body parameters

- `display_name: optional string or null`

  Human-friendly display name.

  minLength: 1, maxLength: 255

- `geo: optional "us" or null`

  Data residency geo. Only `us` is supported.

- `provider_config: optional BetaAWSExternalKeyConfig or BetaGCPExternalKeyConfig or BetaAzureExternalKeyConfigParam or null`

  The KMS provider and the identifiers needed to locate and authenticate to the key.

  - `BetaAWSExternalKeyConfig object`

    - `type: "aws"`

    - `kms_arn: string`

      Full ARN of the AWS KMS key. On Claude Platform on AWS, alias ARNs are rejected, and your organization's own key must be a single-Region key.

      maxLength: 2048

    - `region: optional string or null`

      AWS region. Derived from `kms_arn` if omitted.

    - `role_arn: optional string or null`

      **Deprecated**: Leave this field out.

      IAM role ARN. This field is ignored.

  - `BetaGCPExternalKeyConfig object`

    - `type: "gcp"`

    - `key_name: string`

      Full resource name of the Cloud KMS key.

  - `BetaAzureExternalKeyConfigParam object`

    Azure Key Vault provider configuration.

    - `type: "azure"`

    - `key_name: string`

      Name of the key within the vault.

    - `tenant_id: string`

      Azure AD tenant ID.

    - `vault_uri: string`

      Key Vault data-plane URI: `https://{vault-name}.vault.azure.net` or `https://{hsm-name}.managedhsm.azure.net`.

    - `client_id: optional string or null`

      Azure AD application (client) ID. Omit to use Anthropic's multitenant app. Provide only if using a single-tenant app registration in the customer's directory.

### Returns

- `BetaExternalKey object`

  Customer-managed encryption key (CMEK) config belonging to the caller's organization.

  Configs are organization-scoped. Workspaces attach to a config; once any
  workspace references it, the provider fields become effectively immutable,
  because existing encrypted data needs the config for decryption.

  - `type: "external_key"`

    default: external_key

  - `id: string`

    Identifier of the external key config: a tagged ID prefixed `ekey_`, or, on Claude Platform on AWS, an AWS KMS key's ARN.

  - `attachment: BetaExternalKeyAttachedAttachment or BetaExternalKeyUnattachedAttachment`

    Whether any workspace uses this config to encrypt its data. Live and archived workspaces count (an archived workspace's data remains encrypted under the config); deleted workspaces do not. Only an `attached` config is used by the encryption path; an `unattached` config is inert and can be deleted.

    - `BetaExternalKeyAttachedAttachment object`

      - `type: "attached"`

        default: attached

    - `BetaExternalKeyUnattachedAttachment object`

      - `type: "unattached"`

        default: unattached

  - `created_at: string`

    format: date-time

  - `display_name: string or null`

    Human-friendly display name. Null if none was set.

  - `geo: string`

    Data residency geo. Selects the region this key is used in.

  - `provider_config: BetaAWSExternalKeyConfig or BetaGCPExternalKeyConfig or BetaAzureExternalKeyConfig`

    The KMS provider and the identifiers needed to locate and authenticate to the key.

    - `BetaAWSExternalKeyConfig object`

      - `type: "aws"`

      - `kms_arn: string`

        Full ARN of the AWS KMS key. On Claude Platform on AWS, alias ARNs are rejected, and your organization's own key must be a single-Region key.

        maxLength: 2048

      - `region: optional string or null`

        AWS region. Derived from `kms_arn` if omitted.

      - `role_arn: optional string or null`

        **Deprecated**: Leave this field out.

        IAM role ARN. This field is ignored.

    - `BetaGCPExternalKeyConfig object`

      - `type: "gcp"`

      - `key_name: string`

        Full resource name of the Cloud KMS key.

    - `BetaAzureExternalKeyConfig object`

      - `type: "azure"`

      - `key_name: string`

        Name of the key within the vault.

      - `tenant_id: string`

        Azure AD tenant ID.

      - `vault_uri: string`

        Key Vault data-plane URI: `https://{vault-name}.vault.azure.net` or `https://{hsm-name}.managedhsm.azure.net`.

      - `client_id: optional string or null`

        Azure AD application (client) ID. Omit to use Anthropic's multitenant app. Provide only if using a single-tenant app registration in the customer's directory.

  - `updated_at: string`

    format: date-time

  - `user_profile_id: string or null`

    ID of the user profile the key is bound to, or null if the key is not bound to one. A key bound to a user profile can only be attached to a Workspace that has the same user profile. A key that isn't bound can only be attached to a Workspace that has no user profile.

### Errors

Any method can also return the general [HTTP errors](https://platform.claude.com/docs/en/api/errors?sdk=http).

Each code below is the value of `error.details.error_code` in the response body.

- `external_key_in_workspace_policy` (HTTP status 400)

  The External Key can't be deleted or reconfigured while the organization's Workspace Policy lists it as an allowed key.

- `sandbox_egress_restricted` (HTTP status 403)

  The request came from a Claude sandbox with restricted network access, and such sandboxes are not allowed to make this request. Send it from outside the sandbox, or from a sandbox with unrestricted network access.

### Example

```bash
curl https://api.anthropic.com/v1/organizations/external_keys/$EXTERNAL_KEY_ID \
    -H 'Content-Type: application/json' \
    -H 'anthropic-version: 2026-10-21' \
    -H "Authorization: Bearer $ANTHROPIC_API_KEY" \
    -d '{}'
```

#### Response (200)

```json
{
  "id": "ekey_01SDCCSbTxrXDpWc1phhtcfK",
  "attachment": {
    "type": "attached"
  },
  "created_at": "2024-10-30T23:58:27.427722Z",
  "display_name": "prod-us-key",
  "geo": "us",
  "provider_config": {
    "kms_arn": "arn:aws:kms:us-east-1:111122223333:key/abcd1234-5678-90ab-cdef-000011112222",
    "type": "aws",
    "region": "us-east-1",
    "role_arn": "arn:aws:iam::111122223333:role/anthropic-cmek"
  },
  "type": "external_key",
  "updated_at": "2024-10-30T23:58:27.427722Z",
  "user_profile_id": "uprof_01SDCCSbTxrXDpWc1phhtcfK"
}
```

### Example (Claude Platform on AWS)

```bash
curl https://aws-external-anthropic.$AWS_REGION.api.aws/v1/organizations/external_keys/$EXTERNAL_KEY_ID \
    -H 'Content-Type: application/json' \
    -H 'anthropic-version: 2026-10-21' \
    --aws-sigv4 "aws:amz:$AWS_REGION:aws-external-anthropic" \
    --user "$AWS_ACCESS_KEY_ID:$AWS_SECRET_ACCESS_KEY" \
    -H "x-amz-security-token: $AWS_SESSION_TOKEN" \
    -H "anthropic-workspace-id: $ANTHROPIC_AWS_WORKSPACE_ID" \
    -d '{}'
```

### Example (Google Cloud, Anthropic managed)

```bash
curl https://claude.googleapis.com/v1/projects/$ANTHROPIC_GOOGLE_CLOUD_PROJECT/locations/global/claudeOrganization/invoke/v1/organizations/external_keys/$EXTERNAL_KEY_ID \
    -H 'Content-Type: application/json' \
    -H 'anthropic-version: 2026-10-21' \
    -H "Authorization: Bearer $(gcloud auth application-default print-access-token)" \
    -d '{}'
```

## Delete External Key

**DELETE** `/v1/organizations/external_keys/{external_key_id}`

Delete an external key config.

The request is rejected if any workspace, live or archived, still references this config.
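
A cleanup script can read the config first and skip the delete while it is attached. The following is a minimal sketch with a hypothetical `delete_if_unattached` helper; it assumes `attachment` holds only the `type` field, as documented on this page.

```bash
# Hypothetical helper: delete the config only if it reports "unattached".
# $1 = external key ID
delete_if_unattached() {
  url="https://api.anthropic.com/v1/organizations/external_keys/$1"
  key=$(curl -sS --fail "$url" \
      -H 'anthropic-version: 2026-10-21' \
      -H "Authorization: Bearer $ANTHROPIC_API_KEY") || return 1

  # Strip whitespace so the match works on compact or pretty-printed JSON.
  # Assumption: attachment contains only the type field.
  if ! printf '%s' "$key" | tr -d '[:space:]' | grep -qF '"attachment":{"type":"unattached"}'; then
    echo "$1 is still attached; skipping delete" >&2
    return 1
  fi

  curl -sS --fail "$url" \
      -X DELETE \
      -H 'anthropic-version: 2026-10-21' \
      -H "Authorization: Bearer $ANTHROPIC_API_KEY"
}
```

The check is advisory: a workspace could attach between the two calls, and the delete can still fail with `external_key_in_workspace_policy`.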

### Path parameters

- `external_key_id: string`

  ID of the External Key.

  maxLength: 2048

### Headers

- `"anthropic-version": optional string`

  The version of the Claude API you want to use.

  Read more about [versioning and our version history](https://platform.claude.com/docs/en/api/versioning?sdk=http).

### Returns

- `type: "external_key_deleted"`

  default: external_key_deleted

- `external_key_id: string`

  ID of the deleted External Key.

- `id: string`

  **Deprecated**: Use `external_key_id` instead; `id` always has the same value.

  ID of the deleted External Key.

### Errors

Any method can also return the general [HTTP errors](https://platform.claude.com/docs/en/api/errors?sdk=http).

Each code below is the value of `error.details.error_code` in the response body.

- `external_key_in_workspace_policy` (HTTP status 400)

  The External Key can't be deleted or reconfigured while the organization's Workspace Policy lists it as an allowed key.

- `sandbox_egress_restricted` (HTTP status 403)

  The request came from a Claude sandbox with restricted network access, and such sandboxes are not allowed to make this request. Send it from outside the sandbox, or from a sandbox with unrestricted network access.

### Example

```bash
curl https://api.anthropic.com/v1/organizations/external_keys/$EXTERNAL_KEY_ID \
    -X DELETE \
    -H 'anthropic-version: 2026-10-21' \
    -H "Authorization: Bearer $ANTHROPIC_API_KEY"
```

#### Response (200)

```json
{
  "id": "ekey_01AbCdEfGhIjKlMnOpQrStUv",
  "external_key_id": "ekey_01AbCdEfGhIjKlMnOpQrStUv",
  "type": "external_key_deleted"
}
```

### Example (Claude Platform on AWS)

```bash
curl https://aws-external-anthropic.$AWS_REGION.api.aws/v1/organizations/external_keys/$EXTERNAL_KEY_ID \
    -X DELETE \
    -H 'anthropic-version: 2026-10-21' \
    --aws-sigv4 "aws:amz:$AWS_REGION:aws-external-anthropic" \
    --user "$AWS_ACCESS_KEY_ID:$AWS_SECRET_ACCESS_KEY" \
    -H "x-amz-security-token: $AWS_SESSION_TOKEN" \
    -H "anthropic-workspace-id: $ANTHROPIC_AWS_WORKSPACE_ID"
```

### Example (Google Cloud, Anthropic managed)

```bash
curl https://claude.googleapis.com/v1/projects/$ANTHROPIC_GOOGLE_CLOUD_PROJECT/locations/global/claudeOrganization/invoke/v1/organizations/external_keys/$EXTERNAL_KEY_ID \
    -X DELETE \
    -H 'anthropic-version: 2026-10-21' \
    -H "Authorization: Bearer $(gcloud auth application-default print-access-token)"
```

## Validate External Key

**POST** `/v1/organizations/external_keys/{external_key_id}/validate`

Validate an external key config against the customer's KMS.

Anthropic performs an encrypt/decrypt roundtrip against the configured
KMS key and waits up to 30 seconds for the result. The `status` field of
the response body is `success` if the roundtrip succeeded, or `failure`
(with a message in `error`) if it failed or timed out.
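
A failed roundtrip can still arrive as HTTP 200, so a script needs to inspect `status` rather than rely on the HTTP code. A minimal sketch follows. The `validate_external_key` name, its return codes, and the 45-second client timeout (chosen to exceed the 30-second server wait) are assumptions.

```bash
# Hypothetical helper. $1 = external key ID
# Returns 0 on success, 1 on a failed roundtrip, 2 on an HTTP or network error.
validate_external_key() {
  # Assumption: 45 seconds leaves headroom over the 30-second server wait.
  body=$(curl -sS --fail --max-time 45 \
      "https://api.anthropic.com/v1/organizations/external_keys/$1/validate" \
      -X POST \
      -H 'Content-Length: 0' \
      -H 'anthropic-version: 2026-10-21' \
      -H "Authorization: Bearer $ANTHROPIC_API_KEY") || return 2

  # Strip whitespace, then look for a successful status in the body.
  if printf '%s' "$body" | tr -d '[:space:]' | grep -qF '"status":"success"'; then
    echo "validation succeeded"
  else
    printf 'validation failed: %s\n' "$body" >&2
    return 1
  fi
}
```

Separate return codes let a caller distinguish a KMS-side failure from a request that never completed.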

### Path parameters

- `external_key_id: string`

  ID of the External Key.

  maxLength: 2048

### Headers

- `"anthropic-version": optional string`

  The version of the Claude API you want to use.

  Read more about [versioning and our version history](https://platform.claude.com/docs/en/api/versioning?sdk=http).

### Returns

- `type: "external_key_validation"`

  default: external_key_validation

- `error: string or null`

  Error message when status is `failure`. Null otherwise.

- `status: "failure" or "success"`

  `success`: the encrypt/decrypt roundtrip succeeded. `failure`: the roundtrip failed or timed out; see `error`.

  - `"failure"`

  - `"success"`

### Errors

Any method can also return the general [HTTP errors](https://platform.claude.com/docs/en/api/errors?sdk=http).

Each code below is the value of `error.details.error_code` in the response body.

- `sandbox_egress_restricted` (HTTP status 403)

  The request came from a Claude sandbox with restricted network access, and such sandboxes are not allowed to make this request. Send it from outside the sandbox, or from a sandbox with unrestricted network access.

### Example

```bash
curl https://api.anthropic.com/v1/organizations/external_keys/$EXTERNAL_KEY_ID/validate \
    -X POST \
    -H 'Content-Length: 0' \
    -H 'anthropic-version: 2026-10-21' \
    -H "Authorization: Bearer $ANTHROPIC_API_KEY"
```

#### Response (200)

```json
{
  "error": "error",
  "status": "failure",
  "type": "external_key_validation"
}
```

### Example (Google Cloud, Anthropic managed)

```bash
curl https://claude.googleapis.com/v1/projects/$ANTHROPIC_GOOGLE_CLOUD_PROJECT/locations/global/claudeOrganization/invoke/v1/organizations/external_keys/$EXTERNAL_KEY_ID/validate \
    -X POST \
    -H 'Content-Length: 0' \
    -H 'anthropic-version: 2026-10-21' \
    -H "Authorization: Bearer $(gcloud auth application-default print-access-token)"
```

## Domain types

### Beta AWS External Key Config

- `BetaAWSExternalKeyConfig object`

  - `type: "aws"`

  - `kms_arn: string`

    Full ARN of the AWS KMS key. On Claude Platform on AWS, alias ARNs are rejected, and your organization's own key must be a single-Region key.

    maxLength: 2048

  - `region: optional string or null`

    AWS region. Derived from `kms_arn` if omitted.

  - `role_arn: optional string or null`

    **Deprecated**: Leave this field out.

    IAM role ARN. This field is ignored.
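
The sketch below checks the `kms_arn` of your organization's own key against the Claude Platform on AWS rules before building the config, and shows where the region sits inside the ARN. It relies on the standard AWS ARN layout (`arn:partition:service:region:account:resource`) and on multi-Region key IDs starting with `mrk-`. The `check_kms_arn` helper and the sample ARN are hypothetical, and this is a client-side approximation rather than the server's validation logic.

```bash
#!/usr/bin/env bash

# Hypothetical helper for your organization's own key: print the region of a single-Region KMS key ARN,
# or fail for alias ARNs, multi-Region keys, and anything that is not a KMS key ARN.
check_kms_arn() {
  local prefix partition service region account resource
  IFS=: read -r prefix partition service region account resource <<< "$1"
  if [[ $prefix != arn || $service != kms ]]; then
    echo "not a KMS ARN" >&2
    return 1
  fi
  case $resource in
    alias/*)   echo "alias ARNs are rejected" >&2; return 1 ;;
    key/mrk-*) echo "multi-Region key; your organization's own key must be a single-Region key" >&2; return 1 ;;
    key/*)     printf '%s\n' "$region" ;;
    *)         echo "unrecognized KMS resource" >&2; return 1 ;;
  esac
}

# Placeholder ARN, not a real key.
kms_arn='arn:aws:kms:us-east-1:111122223333:key/1234abcd-12ab-34cd-56ef-1234567890ab'

# Emit the config only if the ARN passes; role_arn is left out because it is deprecated.
if region=$(check_kms_arn "$kms_arn"); then
  printf '{"type": "aws", "kms_arn": "%s", "region": "%s"}\n' "$kms_arn" "$region"
fi
```

Sending `region` is optional, since it is derived from `kms_arn` when omitted.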

### Beta Azure External Key Config

- `BetaAzureExternalKeyConfig object`

  - `type: "azure"`

  - `key_name: string`

    Name of the key within the vault.

  - `tenant_id: string`

    Azure AD tenant ID.

  - `vault_uri: string`

    Key Vault data-plane URI: `https://{vault-name}.vault.azure.net` or `https://{hsm-name}.managedhsm.azure.net`.

  - `client_id: optional string or null`

    Azure AD application (client) ID. Omit to use Anthropic's multitenant app. Provide only if using a single-tenant app registration in the customer's directory.

### Beta Azure External Key Config Param

- `BetaAzureExternalKeyConfigParam object`

  Azure Key Vault provider configuration.

  - `type: "azure"`

  - `key_name: string`

    Name of the key within the vault.

  - `tenant_id: string`

    Azure AD tenant ID.

  - `vault_uri: string`

    Key Vault data-plane URI: `https://{vault-name}.vault.azure.net` or `https://{hsm-name}.managedhsm.azure.net`.

  - `client_id: optional string or null`

    Azure AD application (client) ID. Omit to use Anthropic's multitenant app. Provide only if using a single-tenant app registration in the customer's directory.
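
As a minimal sketch, the function below assembles an Azure config, accepts either documented `vault_uri` form, and includes `client_id` only when one is supplied. The `azure_provider_config` helper and all sample values are hypothetical, and it assumes the inputs contain no characters that need JSON escaping.

```bash
#!/usr/bin/env bash

# Hypothetical helper. Arguments: vault_uri key_name tenant_id [client_id]
# Assumption: no argument contains quotes or backslashes.
azure_provider_config() {
  local vault_uri=$1 key_name=$2 tenant_id=$3 client_id=${4:-}
  # Match the Key Vault and Managed HSM data-plane URI forms.
  local re='^https://[^./]+\.(vault|managedhsm)\.azure\.net$'
  if ! [[ $vault_uri =~ $re ]]; then
    echo "unexpected vault_uri: $vault_uri" >&2
    return 1
  fi
  printf '{"type": "azure", "vault_uri": "%s", "key_name": "%s", "tenant_id": "%s"' \
    "$vault_uri" "$key_name" "$tenant_id"
  # Omitting client_id selects Anthropic's multitenant app.
  if [[ -n $client_id ]]; then
    printf ', "client_id": "%s"' "$client_id"
  fi
  printf '}\n'
}

# Placeholder values, no client_id.
azure_provider_config https://example-vault.vault.azure.net example-key \
  00000000-0000-0000-0000-000000000000
```

Pass a fourth argument only when using a single-tenant app registration.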

### Beta External Key

- `BetaExternalKey object`

  Customer-managed encryption key (CMEK) external key config belonging to the caller's organization.

  Configs are organization-scoped, and workspaces attach to them. Once any workspace references a config, its provider fields become effectively immutable, because decrypting existing encrypted data requires that config.

  - `type: "external_key"`

    default: external_key

  - `id: string`

    Identifier of the external key config: a tagged ID prefixed `ekey_`, or, on Claude Platform on AWS, an AWS KMS key's ARN.

  - `attachment: BetaExternalKeyAttachedAttachment or BetaExternalKeyUnattachedAttachment`

    Whether any workspace uses this config to encrypt its data. Live and archived workspaces count (an archived workspace's data remains encrypted under the config); deleted workspaces do not. The encryption path uses only attached configs; an `unattached` config is inert and can be deleted.

    - `BetaExternalKeyAttachedAttachment object`

      - `type: "attached"`

        default: attached

    - `BetaExternalKeyUnattachedAttachment object`

      - `type: "unattached"`

        default: unattached

  - `created_at: string`

    format: date-time

  - `display_name: string or null`

    Human-friendly display name. Null if none was set.

  - `geo: string`

    Data residency geo. Selects the region this key is used in.

  - `provider_config: BetaAWSExternalKeyConfig or BetaGCPExternalKeyConfig or BetaAzureExternalKeyConfig`

    KMS provider identity and auth coordinates.

    - `BetaAWSExternalKeyConfig object`

      - `type: "aws"`

      - `kms_arn: string`

        Full ARN of the AWS KMS key. On Claude Platform on AWS, alias ARNs are rejected, and your organization's own key must be a single-Region key.

        maxLength: 2048

      - `region: optional string or null`

        AWS region. Derived from `kms_arn` if omitted.

      - `role_arn: optional string or null`

        **Deprecated**: Leave this field out.

        IAM role ARN. This field is ignored.

    - `BetaGCPExternalKeyConfig object`

      - `type: "gcp"`

      - `key_name: string`

        Full resource name of the Cloud KMS key.

    - `BetaAzureExternalKeyConfig object`

      - `type: "azure"`

      - `key_name: string`

        Name of the key within the vault.

      - `tenant_id: string`

        Azure AD tenant ID.

      - `vault_uri: string`

        Key Vault data-plane URI: `https://{vault-name}.vault.azure.net` or `https://{hsm-name}.managedhsm.azure.net`.

      - `client_id: optional string or null`

        Azure AD application (client) ID. Omit to use Anthropic's multitenant app. Provide only if using a single-tenant app registration in the customer's directory.

  - `updated_at: string`

    format: date-time

  - `user_profile_id: string or null`

    ID of the user profile the key is bound to, or null if the key is not bound to one. A bound key can be attached only to a workspace with the same user profile; an unbound key can be attached only to a workspace with no user profile.
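
The `attachment` and `user_profile_id` rules can be modeled as two small checks. This is a sketch of the rules as described, not the service's implementation: the helpers `attachment_type` and `profiles_match`, the state labels `live`, `archived`, and `deleted`, and the sample profile IDs are hypothetical, and an empty string stands in for null.

```bash
#!/usr/bin/env bash

# Hypothetical helper: given the states of the workspaces that reference a config,
# print "attached" if any is live or archived, otherwise "unattached".
attachment_type() {
  local state
  for state in "$@"; do
    if [[ $state == live || $state == archived ]]; then
      echo attached
      return 0
    fi
  done
  echo unattached
}

# Hypothetical helper: succeed when the key's and the workspace's user profiles match.
# Assumption: an empty string represents a null user profile.
profiles_match() {
  [[ $1 == "$2" ]]
}

attachment_type archived deleted   # prints "attached"
attachment_type deleted            # prints "unattached"

if profiles_match profile-a ""; then
  echo "profiles match"
else
  echo "a bound key cannot attach to a workspace with no user profile"
fi
```

Both binding cases reduce to one equality test, because an unbound key and a workspace without a user profile both have a null value.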

### Beta External Key Attached Attachment

- `BetaExternalKeyAttachedAttachment object`

  - `type: "attached"`

    default: attached

### Beta External Key Unattached Attachment

- `BetaExternalKeyUnattachedAttachment object`

  - `type: "unattached"`

    default: unattached

### Beta GCP External Key Config

- `BetaGCPExternalKeyConfig object`

  - `type: "gcp"`

  - `key_name: string`

    Full resource name of the Cloud KMS key.
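
To show what a full resource name looks like, this sketch builds a GCP config from its parts. It assumes `key_name` takes the standard Cloud KMS key form `projects/{project}/locations/{location}/keyRings/{key-ring}/cryptoKeys/{key}`; the `gcp_provider_config` helper and the sample values are hypothetical.

```bash
#!/usr/bin/env bash

# Hypothetical helper. Arguments: project location key_ring key
# Assumption: key_name is the standard Cloud KMS key resource name.
gcp_provider_config() {
  local key_name="projects/$1/locations/$2/keyRings/$3/cryptoKeys/$4"
  printf '{"type": "gcp", "key_name": "%s"}\n' "$key_name"
}

# Placeholder values, not a real key.
gcp_provider_config example-project us example-ring example-key
```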

### External Key Delete Response

- `ExternalKeyDeleteResponse object`

  - `type: "external_key_deleted"`

    default: external_key_deleted

  - `external_key_id: string`

    ID of the deleted External Key.

  - `id: string`

    **Deprecated**: Use `external_key_id` instead; `id` always has the same value.

    ID of the deleted External Key.

### External Key Validate Response

- `ExternalKeyValidateResponse object`

  Result of a validation roundtrip against the customer's KMS.

  Both outcomes return HTTP 200, because the validation operation itself completed; `status` indicates whether the key works.

  - `type: "external_key_validation"`

    default: external_key_validation

  - `error: string or null`

    Error message when `status` is `failure`. Null otherwise.

  - `status: "failure" or "success"`

    `success` means the encrypt/decrypt roundtrip succeeded. `failure` means the roundtrip failed or timed out; see `error` for details.

    - `"failure"`

    - `"success"`
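
Because both outcomes return HTTP 200, checking the HTTP status alone would treat a broken key as working. The sketch below inspects `status` in the body instead. The helpers `validate_external_key` and `key_works` and the sample bodies are hypothetical, and it assumes a regular expression match is sufficient for reading the field.

```bash
#!/usr/bin/env bash

# Hypothetical helper: call the validate endpoint and print the response body.
# --fail makes curl exit non-zero on HTTP errors, but not on a 200 with status "failure".
validate_external_key() {
  curl -sS --fail "https://api.anthropic.com/v1/organizations/external_keys/$1/validate" \
    -X POST \
    -H 'Content-Length: 0' \
    -H 'anthropic-version: 2026-10-21' \
    -H "Authorization: Bearer $ANTHROPIC_API_KEY"
}

# Hypothetical helper: succeed only when the body reports status "success".
# Assumption: a regex is enough here; a JSON parser is more robust.
key_works() {
  local re='"status"[[:space:]]*:[[:space:]]*"success"'
  [[ $1 =~ $re ]]
}

# Illustrative bodies; the API returns HTTP 200 for both.
ok='{"error": null, "status": "success", "type": "external_key_validation"}'
bad='{"error": "error", "status": "failure", "type": "external_key_validation"}'

for body in "$ok" "$bad"; do
  if key_works "$body"; then echo "key works"; else echo "validation failed"; fi
done
```

Against the live API, combine the two checks with `body=$(validate_external_key "$EXTERNAL_KEY_ID") && key_works "$body"`, which fails on either an HTTP error or a failed roundtrip.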