---
title: External Storage
url: https://platform.claude.com/docs/en/api/beta/organization/external_storage
---

# External Storage

## Create External Storage

**POST** `/v1/organizations/external_storage`

Register a bucket in the organization's own cloud account. The storage is saved
with status `pending_configuration` and is verified when it is activated.

### Headers

- `"anthropic-version": optional string`

  The version of the Claude API you want to use.

  Read more about [versioning and our version history](https://platform.claude.com/docs/en/api/versioning?sdk=http).

- `"anthropic-beta": array of AnthropicBeta`

  This endpoint is in beta: requests must send `efs-2026-10-01` in this header.

  - `string`

  - `"computer-use-2024-10-22"`

  - `"computer-use-2025-01-24"`

  - `"output-128k-2025-02-19"`

  - `"mcp-client-2025-04-04"`

  - `"mcp-client-2025-11-20"`

  - `"dev-full-thinking-2025-05-14"`

  - `"interleaved-thinking-2025-05-14"`

  - `"code-execution-2025-05-22"`

  - `"context-1m-2025-08-07"`

  - `"context-management-2025-06-27"`

  - `"model-context-window-exceeded-2025-08-26"`

  - `"fast-mode-2026-02-01"`

  - `"output-300k-2026-03-24"`

  - `"user-profiles-2026-03-24"`

  - `"user-profiles-2026-08-18"`

  - `"user-profiles-2026-09-04"`

  - `"advisor-tool-2026-03-01"`

  - `"managed-agents-2026-04-01"`

  - `"dreaming-2026-04-21"`

  - `"thinking-token-count-2026-05-13"`

  - `"server-side-fallback-2026-06-01"`

  - `"server-side-fallback-2026-07-01"`

  - `"fallback-credit-2026-06-01"`

  - `"fallback-credit-2026-07-01"`

  - `"agent-memory-2026-07-22"`

  - `"mid-conversation-tool-changes-2026-07-01"`

  - `"compact-2026-01-12"`

  - `"computer-use-2025-11-24"`

  - `"mcp-tunnels-2026-06-22"`

  - `"structured-outputs-2025-11-13"`

  - `"task-budgets-2026-03-13"`

  - `"thinking-display-updates-2026-08-18"`

  - `"mid-conversation-output-config-2026-07-01"`

  - `"thinking-binding-controls-2026-08-01"`

  - `"mid-conversation-system-clear-at-2026-08-21"`

  - `"compact-2026-09-04"`

  - `"inline-tools-2026-09-15"`

  - `"mcp-client-2026-09-15"`

  - `"ce-plugins-2026-09-01"`

  - `"spend-limit-reads-2026-09-26"`

  - `"telemetry-destinations-2026-08-11"`

  - `"webhooks-2026-10-07"`

  - `"admin-user-sign-out-2026-10-08"`

  - `"message-threads-2026-08-12"`

  - `"analytics-usage-cost-2026-08-24"`

  - `"experimental-claude-tag-2026-10-21"`

  - `"admin-ip-allowlist-2026-10-22"`

  - `"ce-claude-code-managed-settings-2026-10-06"`

  - `"ce-connectors-2026-09-16"`

  - `"ce-project-tags-2026-10-09"`

  - `"efs-2026-10-01"`

  - `"google-managed-data-controls-2026-09-01"`

  - `"mcp-client-2026-11-21"`

  - `"platform-efs-attestation-2026-11-05"`

  - `"resumption-2026-10-08"`

  - `"thinking-display-titles-2026-12-01"`

  - `"user-profiles-billing-2026-10-01"`

### Body parameters

- `provider_config: BetaAWSExternalStorageConfigParam or BetaGCPExternalStorageConfigParam`

  - `BetaAWSExternalStorageConfigParam object`

    An Amazon S3 bucket.

    - `type: "aws"`

    - `account_id: string`

      12-digit ID of the AWS account that owns the bucket.

    - `bucket_name: string`

      The bucket's name, without `s3://`: 3 to 63 lower-case letters, digits and hyphens, starting and ending with a letter or digit.

    - `region: string`

      The bucket's AWS region. Activating the storage fails if Anthropic can't use buckets in that region.

  - `BetaGCPExternalStorageConfigParam object`

    A Google Cloud Storage bucket.

    - `type: "gcp"`

    - `bucket_name: string`

      The bucket's name, without `gs://`: 3 to 63 lower-case letters, digits and hyphens, starting and ending with a letter or digit. It can't start with `goog` or contain `google`.

    - `project_number: string`

      Project number, not project ID, of the Google Cloud project that holds the bucket.

    - `region: string`

      The bucket's Google Cloud region, such as `us-east5`: one of the single regions that the setup guide lists. Dual-regions and multi-regions aren't supported.

- `display_name: optional string or null`

  Human-friendly display name.

  minLength: 1, maxLength: 255

- `user_profile_id: optional string or null`

  The user profile to bind the storage to. The binding can't be changed later. The storage can be attached only to Workspaces with this profile, and the bucket's setup must name the same user profile ID.
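
The `bucket_name` rules above can be checked locally before sending a request. This is a minimal sketch: `valid_bucket_name` is a hypothetical helper, not part of the API, and it covers only the naming rules listed here. The API may still reject a name that passes.

```bash
# Hypothetical helper: exit status 0 if the name follows the rules above.
# Usage: valid_bucket_name <aws|gcp> <bucket_name>
valid_bucket_name() {
  # 3 to 63 lower-case letters, digits and hyphens,
  # starting and ending with a letter or digit.
  printf '%s\n' "$2" | LC_ALL=C grep -Eqx '[a-z0-9][a-z0-9-]{1,61}[a-z0-9]' || return 1

  # Google Cloud Storage names also can't start with "goog" or contain "google".
  if [ "$1" = gcp ]; then
    case "$2" in
      goog* | *google*) return 1 ;;
    esac
  fi
  return 0
}

valid_bucket_name aws acme-safety-retention && echo ok  # prints "ok"
valid_bucket_name gcp my-google-logs || echo rejected   # prints "rejected"
```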

### Returns

- `BetaExternalStorage object`

  A storage bucket in the organization's own cloud account. Anthropic writes
  inference data to it from each Workspace it is attached to.

  - `type: "external_storage"`

    default: external_storage

  - `id: string`

    The External Storage ID, which starts with `estrg_`. Through Claude Platform on AWS, storage whose `provider_config.type` is `aws` has its bucket ARN as its ID instead: `arn:<partition>:s3:::<bucket_name>`, where `<partition>` is the partition of the bucket's region.

  - `created_at: string`

    format: date-time

  - `display_name: string or null`

    Human-friendly display name. Null if none was set.

  - `provider_config: BetaAWSExternalStorageConfig or BetaGCPExternalStorageConfig`

    - `BetaAWSExternalStorageConfig object`

      An Amazon S3 bucket.

      - `type: "aws"`

        default: aws

      - `account_id: string`

        12-digit ID of the AWS account that owns the bucket.

      - `bucket_name: string`

        The bucket's name, without `s3://`.

      - `region: string`

        The bucket's AWS region.

    - `BetaGCPExternalStorageConfig object`

      A Google Cloud Storage bucket.

      - `type: "gcp"`

        default: gcp

      - `bucket_name: string`

        The bucket's name, without `gs://`.

      - `project_number: string`

        Number of the Google Cloud project that holds the bucket.

      - `region: string`

        The bucket's Google Cloud region.

  - `setup_template_version: string or null`

    The version of Anthropic's setup template, identified at activation from the IAM role names this storage uses. Null if no version was recorded, for example when the storage isn't activated yet or isn't on S3.

  - `status: BetaPendingConfigurationExternalStorageStatus or BetaAvailableExternalStorageStatus or BetaActiveExternalStorageStatus or BetaDrainingExternalStorageStatus`

    - `BetaPendingConfigurationExternalStorageStatus object`

      The storage isn't verified yet.

      - `type: "pending_configuration"`

        default: pending_configuration

    - `BetaAvailableExternalStorageStatus object`

      The storage is verified, no Workspace has it attached, and Anthropic doesn't use
      the bucket.

      - `type: "available"`

        default: available

      - `healthy: boolean`

        Whether the bucket passed its latest recorded check. It can stay `true` after the bucket stops working, so don't use it for monitoring.

      - `last_checked_at: string`

        When the bucket's latest recorded check ran, in RFC 3339 format.

        format: date-time

    - `BetaActiveExternalStorageStatus object`

      At least one Workspace has the storage attached.

      - `type: "active"`

        default: active

      - `healthy: boolean`

        Whether the bucket passed its latest recorded check. It can stay `true` after the bucket stops working, so don't use it for monitoring.

      - `last_checked_at: string`

        When the bucket's latest recorded check ran, in RFC 3339 format.

        format: date-time

    - `BetaDrainingExternalStorageStatus object`

      No Workspace has the storage attached. A Workspace can attach it again, unless
      `removal_started` is true.

      - `type: "draining"`

        default: draining

      - `healthy: boolean`

        Whether the bucket passed its latest recorded check. It can stay `true` after the bucket stops working, so don't use it for monitoring.

      - `last_checked_at: string`

        When the bucket's latest recorded check ran, in RFC 3339 format.

        format: date-time

      - `removal_started: boolean`

        True once a delete request has started removing this storage. Removal can't be undone: the storage can no longer be attached, and another delete request finishes the removal.

        default: false

  - `updated_at: string`

    format: date-time

  - `user_profile_id: string or null`

    The user profile the storage is bound to, or null.
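
A client usually branches on `status.type` first, because `removal_started` appears only on `draining` storage. The sketch below restates the four statuses that way; `describe_status` is a hypothetical helper and its messages are illustrative paraphrases, not API output.

```bash
# Hypothetical helper: summarize a storage status in one line.
# Usage: describe_status <status.type> [status.removal_started]
describe_status() {
  # removal_started defaults to false when it isn't passed.
  case "$1:${2:-false}" in
    pending_configuration:*) echo "not verified yet" ;;
    available:*)             echo "verified, not attached, bucket not in use" ;;
    active:*)                echo "attached to at least one Workspace" ;;
    draining:true)           echo "removal started, delete again to finish" ;;
    draining:*)              echo "not attached, can be attached again" ;;
    *)                       echo "unknown status: $1" >&2; return 1 ;;
  esac
}

describe_status draining true  # prints "removal started, delete again to finish"
```

The fallback branch fails loudly instead of guessing, which is safer if a status type not listed here ever appears.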

### Errors

Any method can also return the general [HTTP errors](https://platform.claude.com/docs/en/api/errors?sdk=http).

Each code below is the value of `error.details.error_code` in the response body.

- `access_transparency_required` (HTTP status 400)

  The request needs Access Transparency, which is off, and the request can't turn it on. The error's `message` says what to do next.

- `grant_required` (HTTP status 400)

  Anthropic has not approved External Storage for the organization, the Workspace, or (for storage bound to a user profile) that user profile. Contact your Anthropic account team.

- `organization_not_eligible` (HTTP status 400)

  The feature isn't offered to this organization. The error's `message` either names the kind of organization that isn't eligible or says to contact your Anthropic account team.

- `provider_not_allowed` (HTTP status 400)

  The request can't use External Storage on this cloud provider. The error's `message` says why.

- `unsupported_region` (HTTP status 400)

  `provider_config.region` is not a region where External Storage is available.

- `user_profile_not_found` (HTTP status 400)

  The request depends on a user profile that does not exist in the organization or is no longer active. The request either names this user profile by ID, or names a resource, such as an External Key, that is bound to it.

- `sandbox_egress_restricted` (HTTP status 403)

  The request came from a Claude sandbox with restricted network access, which is not allowed to call this endpoint. Send it from outside the sandbox, or from a sandbox with unrestricted network access.

- `storage_already_registered` (HTTP status 409)

  The organization already has External Storage for this bucket that it has not deleted. List the organization's External Storage to find it.

- `authorization_check_unavailable` (HTTP status 503)

  One of Anthropic's approvals for the organization could not be read, so no change was made. Retry the request, waiting for the `Retry-After` delay first if the response gives one.
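
Of the codes above, only `authorization_check_unavailable` says to retry. One way to handle it is sketched below. The `create_storage` helper, the three-attempt limit and the two-second fallback are assumptions for illustration, and the sketch reads `Retry-After` only when it is a number of seconds.

```bash
# Hypothetical helper: POST a JSON payload, retrying only on
# authorization_check_unavailable. Prints the last response body.
create_storage() {
  local payload="$1" attempt=1 headers body http_status code delay
  headers=$(mktemp)
  body=$(mktemp)
  while :; do
    http_status=$(curl -sS -D "$headers" -o "$body" -w '%{http_code}' \
        https://api.anthropic.com/v1/organizations/external_storage \
        -H 'Content-Type: application/json' \
        -H 'anthropic-version: 2026-10-21' \
        -H 'anthropic-beta: efs-2026-10-01' \
        -H "Authorization: Bearer $ANTHROPIC_API_KEY" \
        -d "$payload")

    # Extract error.details.error_code; empty if the body has none.
    code=$(sed -n 's/.*"error_code"[[:space:]]*:[[:space:]]*"\([a-z_]*\)".*/\1/p' "$body")

    # Assumption: give up after three attempts.
    if [ "$code" != authorization_check_unavailable ] || [ "$attempt" -ge 3 ]; then
      break
    fi

    # Use a numeric Retry-After if present; otherwise wait 2 seconds (assumed default).
    delay=$(tr -d '\r' < "$headers" | sed -n 's/^[Rr]etry-[Aa]fter: *\([0-9][0-9]*\)$/\1/p')
    sleep "${delay:-2}"
    attempt=$((attempt + 1))
  done
  cat "$body"
  rm -f "$headers" "$body"
  [ "$http_status" = 200 ]
}
```

Call it with the JSON request body as its only argument. It exits non-zero unless the final response is a 200.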

### Example

```bash
# Register an S3 bucket and bind it to a user profile.
curl https://api.anthropic.com/v1/organizations/external_storage \
    -H 'Content-Type: application/json' \
    -H 'anthropic-version: 2026-10-21' \
    -H 'anthropic-beta: efs-2026-10-01' \
    -H "Authorization: Bearer $ANTHROPIC_API_KEY" \
    -d '{
          "provider_config": {
            "account_id": "111122223333",
            "bucket_name": "acme-safety-retention",
            "region": "us-east-1",
            "type": "aws"
          },
          "user_profile_id": "uprof_01SDCCSbTxrXDpWc1phhtcfK"
        }'
```

#### Response (200)

```json
{
  "id": "estrg_01SDCCSbTxrXDpWc1phhtcfK",
  "created_at": "2024-10-30T23:58:27.427722Z",
  "display_name": "display_name",
  "provider_config": {
    "account_id": "111122223333",
    "bucket_name": "acme-safety-retention",
    "region": "us-east-1",
    "type": "aws"
  },
  "setup_template_version": "2",
  "status": {
    "type": "pending_configuration"
  },
  "type": "external_storage",
  "updated_at": "2024-10-30T23:58:27.427722Z",
  "user_profile_id": "uprof_01SDCCSbTxrXDpWc1phhtcfK"
}
```
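
### Example (Google Cloud Storage)

A Google Cloud Storage bucket uses the same endpoint with a `gcp` provider config. The sketch below builds that body from the fields of `BetaGCPExternalStorageConfigParam`; `create_gcp_storage` is a hypothetical wrapper, and it assumes the arguments contain nothing that needs JSON escaping.

```bash
# Hypothetical helper: register a Google Cloud Storage bucket.
# Usage: create_gcp_storage <bucket_name> <project_number> <region>
create_gcp_storage() {
  local payload
  # project_number is a string in the schema, so it stays quoted.
  # Assumption: the arguments need no JSON escaping.
  payload=$(printf '{"provider_config": {"type": "gcp", "bucket_name": "%s", "project_number": "%s", "region": "%s"}}' \
      "$1" "$2" "$3")
  curl https://api.anthropic.com/v1/organizations/external_storage \
      -H 'Content-Type: application/json' \
      -H 'anthropic-version: 2026-10-21' \
      -H 'anthropic-beta: efs-2026-10-01' \
      -H "Authorization: Bearer $ANTHROPIC_API_KEY" \
      -d "$payload"
}
```

For example, `create_gcp_storage acme-safety-retention 123456789012 us-east5`, where `123456789012` is a placeholder project number.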

### Example (Claude Platform on AWS)

```bash
# Same request, signed with AWS Signature Version 4 instead of an API key.
curl "https://aws-external-anthropic.$AWS_REGION.api.aws/v1/organizations/external_storage" \
    -H 'Content-Type: application/json' \
    -H 'anthropic-version: 2026-10-21' \
    -H 'anthropic-beta: efs-2026-10-01' \
    --aws-sigv4 "aws:amz:$AWS_REGION:aws-external-anthropic" \
    --user "$AWS_ACCESS_KEY_ID:$AWS_SECRET_ACCESS_KEY" \
    -H "x-amz-security-token: $AWS_SESSION_TOKEN" \
    -H "anthropic-workspace-id: $ANTHROPIC_AWS_WORKSPACE_ID" \
    -d '{
          "provider_config": {
            "account_id": "111122223333",
            "bucket_name": "acme-safety-retention",
            "region": "us-east-1",
            "type": "aws"
          },
          "user_profile_id": "uprof_01SDCCSbTxrXDpWc1phhtcfK"
        }'
```

## List External Storage

**GET** `/v1/organizations/external_storage`

List the organization's External Storage, newest first.

### Query parameters

- `limit: optional number`

  Number of results per page.

  default: 20, minimum: 1, maximum: 1000

- `page: optional string`

  Opaque cursor from a previous response's `next_page`.

- `"user_profile_ids[]": optional array of string`

  Returns only External Storage bound to one of these user profile IDs (`uprof_...`). An empty entry matches storage bound to no user profile. At most 10 entries, counting repeats.

  maxItems: 10
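
The `user_profile_ids[]` filter can be assembled as a repeated query parameter. This sketch assumes one `user_profile_ids[]=<id>` pair per entry, that an empty entry is sent as an empty value, and that profile IDs need no URL encoding; `profile_filter` is a hypothetical helper.

```bash
# Hypothetical helper: build the user_profile_ids[] part of the query string.
# Pass "" to also match storage bound to no user profile (assumed encoding).
profile_filter() {
  local query="" id
  if [ "$#" -gt 10 ]; then
    echo "at most 10 entries, counting repeats" >&2
    return 1
  fi
  for id in "$@"; do
    # %5B%5D is the percent-encoded form of "[]".
    query="${query}${query:+&}user_profile_ids%5B%5D=${id}"
  done
  printf '%s\n' "$query"
}

# prints user_profile_ids%5B%5D=uprof_01SDCCSbTxrXDpWc1phhtcfK&user_profile_ids%5B%5D=
profile_filter uprof_01SDCCSbTxrXDpWc1phhtcfK ""
```

Append the result to the URL after `?`, and quote the URL so the shell doesn't interpret `&`.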

### Headers

- `"anthropic-version": optional string`

  The version of the Claude API you want to use.

  Read more about [versioning and our version history](https://platform.claude.com/docs/en/api/versioning?sdk=http).

- `"anthropic-beta": array of AnthropicBeta`

  This endpoint is in beta: requests must send `efs-2026-10-01` in this header.

  - `string`

  - `"computer-use-2024-10-22"`

  - `"computer-use-2025-01-24"`

  - `"output-128k-2025-02-19"`

  - `"mcp-client-2025-04-04"`

  - `"mcp-client-2025-11-20"`

  - `"dev-full-thinking-2025-05-14"`

  - `"interleaved-thinking-2025-05-14"`

  - `"code-execution-2025-05-22"`

  - `"context-1m-2025-08-07"`

  - `"context-management-2025-06-27"`

  - `"model-context-window-exceeded-2025-08-26"`

  - `"fast-mode-2026-02-01"`

  - `"output-300k-2026-03-24"`

  - `"user-profiles-2026-03-24"`

  - `"user-profiles-2026-08-18"`

  - `"user-profiles-2026-09-04"`

  - `"advisor-tool-2026-03-01"`

  - `"managed-agents-2026-04-01"`

  - `"dreaming-2026-04-21"`

  - `"thinking-token-count-2026-05-13"`

  - `"server-side-fallback-2026-06-01"`

  - `"server-side-fallback-2026-07-01"`

  - `"fallback-credit-2026-06-01"`

  - `"fallback-credit-2026-07-01"`

  - `"agent-memory-2026-07-22"`

  - `"mid-conversation-tool-changes-2026-07-01"`

  - `"compact-2026-01-12"`

  - `"computer-use-2025-11-24"`

  - `"mcp-tunnels-2026-06-22"`

  - `"structured-outputs-2025-11-13"`

  - `"task-budgets-2026-03-13"`

  - `"thinking-display-updates-2026-08-18"`

  - `"mid-conversation-output-config-2026-07-01"`

  - `"thinking-binding-controls-2026-08-01"`

  - `"mid-conversation-system-clear-at-2026-08-21"`

  - `"compact-2026-09-04"`

  - `"inline-tools-2026-09-15"`

  - `"mcp-client-2026-09-15"`

  - `"ce-plugins-2026-09-01"`

  - `"spend-limit-reads-2026-09-26"`

  - `"telemetry-destinations-2026-08-11"`

  - `"webhooks-2026-10-07"`

  - `"admin-user-sign-out-2026-10-08"`

  - `"message-threads-2026-08-12"`

  - `"analytics-usage-cost-2026-08-24"`

  - `"experimental-claude-tag-2026-10-21"`

  - `"admin-ip-allowlist-2026-10-22"`

  - `"ce-claude-code-managed-settings-2026-10-06"`

  - `"ce-connectors-2026-09-16"`

  - `"ce-project-tags-2026-10-09"`

  - `"efs-2026-10-01"`

  - `"google-managed-data-controls-2026-09-01"`

  - `"mcp-client-2026-11-21"`

  - `"platform-efs-attestation-2026-11-05"`

  - `"resumption-2026-10-08"`

  - `"thinking-display-titles-2026-12-01"`

  - `"user-profiles-billing-2026-10-01"`

### Returns

- `data: array of BetaExternalStorage`

  - `type: "external_storage"`

    default: external_storage

  - `id: string`

    The External Storage ID, which starts with `estrg_`. Through Claude Platform on AWS, storage whose `provider_config.type` is `aws` has its bucket ARN as its ID instead: `arn:<partition>:s3:::<bucket_name>`, where `<partition>` is the partition of the bucket's region.

  - `created_at: string`

    format: date-time

  - `display_name: string or null`

    Human-friendly display name. Null if none was set.

  - `provider_config: BetaAWSExternalStorageConfig or BetaGCPExternalStorageConfig`

    - `BetaAWSExternalStorageConfig object`

      An Amazon S3 bucket.

      - `type: "aws"`

        default: aws

      - `account_id: string`

        12-digit ID of the AWS account that owns the bucket.

      - `bucket_name: string`

        The bucket's name, without `s3://`.

      - `region: string`

        The bucket's AWS region.

    - `BetaGCPExternalStorageConfig object`

      A Google Cloud Storage bucket.

      - `type: "gcp"`

        default: gcp

      - `bucket_name: string`

        The bucket's name, without `gs://`.

      - `project_number: string`

        Number of the Google Cloud project that holds the bucket.

      - `region: string`

        The bucket's Google Cloud region.

  - `setup_template_version: string or null`

    The version of Anthropic's setup template, identified at activation from the IAM role names this storage uses. Null if no version was recorded, for example when the storage isn't activated yet or isn't on S3.

  - `status: BetaPendingConfigurationExternalStorageStatus or BetaAvailableExternalStorageStatus or BetaActiveExternalStorageStatus or BetaDrainingExternalStorageStatus`

    - `BetaPendingConfigurationExternalStorageStatus object`

      The storage isn't verified yet.

      - `type: "pending_configuration"`

        default: pending_configuration

    - `BetaAvailableExternalStorageStatus object`

      The storage is verified, no Workspace has it attached, and Anthropic doesn't use
      the bucket.

      - `type: "available"`

        default: available

      - `healthy: boolean`

        Whether the bucket passed its latest recorded check. It can stay `true` after the bucket stops working, so don't use it for monitoring.

      - `last_checked_at: string`

        When the bucket's latest recorded check ran, in RFC 3339 format.

        format: date-time

    - `BetaActiveExternalStorageStatus object`

      At least one Workspace has the storage attached.

      - `type: "active"`

        default: active

      - `healthy: boolean`

        Whether the bucket passed its latest recorded check. It can stay `true` after the bucket stops working, so don't use it for monitoring.

      - `last_checked_at: string`

        When the bucket's latest recorded check ran, in RFC 3339 format.

        format: date-time

    - `BetaDrainingExternalStorageStatus object`

      No Workspace has the storage attached. A Workspace can attach it again, unless
      `removal_started` is true.

      - `type: "draining"`

        default: draining

      - `healthy: boolean`

        Whether the bucket passed its latest recorded check. It can stay `true` after the bucket stops working, so don't use it for monitoring.

      - `last_checked_at: string`

        When the bucket's latest recorded check ran, in RFC 3339 format.

        format: date-time

      - `removal_started: boolean`

        True once a delete request has started removing this storage. Removal can't be undone: the storage can no longer be attached, and another delete request finishes the removal.

        default: false

  - `updated_at: string`

    format: date-time

  - `user_profile_id: string or null`

    The user profile the storage is bound to, or null.

- `next_page: string or null`

  Opaque cursor for the next page, or null if there are no more results. Pass it as `?page=` to fetch the next page.
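
To read every page, feed each `next_page` value back as `page` until it is null. A minimal sketch follows; `list_all_storage` is a hypothetical helper, the page size of 100 is an arbitrary choice, and the `sed` extraction assumes the cursor contains no JSON escape sequences (a JSON parser is more robust).

```bash
# Hypothetical helper: print the raw JSON body of every page.
list_all_storage() {
  local page="" body
  while :; do
    # -G sends the --data-urlencode values as query parameters.
    # The page parameter is added only once there is a cursor.
    body=$(curl -sS --fail -G https://api.anthropic.com/v1/organizations/external_storage \
        -H 'anthropic-version: 2026-10-21' \
        -H 'anthropic-beta: efs-2026-10-01' \
        -H "Authorization: Bearer $ANTHROPIC_API_KEY" \
        --data-urlencode 'limit=100' \
        ${page:+--data-urlencode "page=$page"}) || return 1
    printf '%s\n' "$body"

    # Matches only a string value, so a null next_page leaves page empty.
    # Assumption: the cursor has no JSON escape sequences.
    page=$(printf '%s\n' "$body" | sed -n 's/.*"next_page"[[:space:]]*:[[:space:]]*"\([^"]*\)".*/\1/p')
    [ -n "$page" ] || break
  done
}
```

Because the cursor is opaque, the sketch URL-encodes it and passes it back unchanged.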

### Example

```bash
# Fetch the first page with the default limit of 20.
curl https://api.anthropic.com/v1/organizations/external_storage \
    -H 'anthropic-version: 2026-10-21' \
    -H 'anthropic-beta: efs-2026-10-01' \
    -H "Authorization: Bearer $ANTHROPIC_API_KEY"
```

#### Response (200)

```json
{
  "data": [
    {
      "id": "estrg_01SDCCSbTxrXDpWc1phhtcfK",
      "created_at": "2024-10-30T23:58:27.427722Z",
      "display_name": "display_name",
      "provider_config": {
        "account_id": "111122223333",
        "bucket_name": "acme-safety-retention",
        "region": "us-east-1",
        "type": "aws"
      },
      "setup_template_version": "2",
      "status": {
        "type": "pending_configuration"
      },
      "type": "external_storage",
      "updated_at": "2024-10-30T23:58:27.427722Z",
      "user_profile_id": "uprof_01SDCCSbTxrXDpWc1phhtcfK"
    }
  ],
  "next_page": "next_page"
}
```

### Example (Claude Platform on AWS)

```bash
# Same request, signed with AWS Signature Version 4 instead of an API key.
curl "https://aws-external-anthropic.$AWS_REGION.api.aws/v1/organizations/external_storage" \
    -H 'anthropic-version: 2026-10-21' \
    -H 'anthropic-beta: efs-2026-10-01' \
    --aws-sigv4 "aws:amz:$AWS_REGION:aws-external-anthropic" \
    --user "$AWS_ACCESS_KEY_ID:$AWS_SECRET_ACCESS_KEY" \
    -H "x-amz-security-token: $AWS_SESSION_TOKEN" \
    -H "anthropic-workspace-id: $ANTHROPIC_AWS_WORKSPACE_ID"
```

## Get External Storage

**GET** `/v1/organizations/external_storage/{external_storage_id}`

Get one of the organization's External Storage resources by ID.

### Path parameters

- `external_storage_id: string`

  The External Storage ID, which starts with `estrg_`. Through Claude Platform on AWS, storage whose `provider_config.type` is `aws` has its bucket ARN as its ID instead: `arn:<partition>:s3:::<bucket_name>`, where `<partition>` is the partition of the bucket's region.
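
On Claude Platform on AWS, the ARN form of the ID can be derived from the bucket name and region. The sketch below assumes three common AWS partitions (`aws`, `aws-cn` and `aws-us-gov`) and treats every other region as `aws`; `storage_arn` is a hypothetical helper, and it doesn't check whether External Storage is available in that region.

```bash
# Hypothetical helper: build arn:<partition>:s3:::<bucket_name>.
# Usage: storage_arn <bucket_name> <region>
storage_arn() {
  local partition
  # Assumption: only these partitions are handled; anything else maps to "aws".
  case "$2" in
    cn-*)     partition=aws-cn ;;
    us-gov-*) partition=aws-us-gov ;;
    *)        partition=aws ;;
  esac
  printf 'arn:%s:s3:::%s\n' "$partition" "$1"
}

storage_arn acme-safety-retention us-east-1  # prints arn:aws:s3:::acme-safety-retention
```

When a previous response is at hand, reusing its `id` avoids building the ARN yourself.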

### Headers

- `"anthropic-version": optional string`

  The version of the Claude API you want to use.

  Read more about [versioning and our version history](https://platform.claude.com/docs/en/api/versioning?sdk=http).

- `"anthropic-beta": array of AnthropicBeta`

  This endpoint is in beta: requests must send `efs-2026-10-01` in this header.

  - `string`

  - `"computer-use-2024-10-22"`

  - `"computer-use-2025-01-24"`

  - `"output-128k-2025-02-19"`

  - `"mcp-client-2025-04-04"`

  - `"mcp-client-2025-11-20"`

  - `"dev-full-thinking-2025-05-14"`

  - `"interleaved-thinking-2025-05-14"`

  - `"code-execution-2025-05-22"`

  - `"context-1m-2025-08-07"`

  - `"context-management-2025-06-27"`

  - `"model-context-window-exceeded-2025-08-26"`

  - `"fast-mode-2026-02-01"`

  - `"output-300k-2026-03-24"`

  - `"user-profiles-2026-03-24"`

  - `"user-profiles-2026-08-18"`

  - `"user-profiles-2026-09-04"`

  - `"advisor-tool-2026-03-01"`

  - `"managed-agents-2026-04-01"`

  - `"dreaming-2026-04-21"`

  - `"thinking-token-count-2026-05-13"`

  - `"server-side-fallback-2026-06-01"`

  - `"server-side-fallback-2026-07-01"`

  - `"fallback-credit-2026-06-01"`

  - `"fallback-credit-2026-07-01"`

  - `"agent-memory-2026-07-22"`

  - `"mid-conversation-tool-changes-2026-07-01"`

  - `"compact-2026-01-12"`

  - `"computer-use-2025-11-24"`

  - `"mcp-tunnels-2026-06-22"`

  - `"structured-outputs-2025-11-13"`

  - `"task-budgets-2026-03-13"`

  - `"thinking-display-updates-2026-08-18"`

  - `"mid-conversation-output-config-2026-07-01"`

  - `"thinking-binding-controls-2026-08-01"`

  - `"mid-conversation-system-clear-at-2026-08-21"`

  - `"compact-2026-09-04"`

  - `"inline-tools-2026-09-15"`

  - `"mcp-client-2026-09-15"`

  - `"ce-plugins-2026-09-01"`

  - `"spend-limit-reads-2026-09-26"`

  - `"telemetry-destinations-2026-08-11"`

  - `"webhooks-2026-10-07"`

  - `"admin-user-sign-out-2026-10-08"`

  - `"message-threads-2026-08-12"`

  - `"analytics-usage-cost-2026-08-24"`

  - `"experimental-claude-tag-2026-10-21"`

  - `"admin-ip-allowlist-2026-10-22"`

  - `"ce-claude-code-managed-settings-2026-10-06"`

  - `"ce-connectors-2026-09-16"`

  - `"ce-project-tags-2026-10-09"`

  - `"efs-2026-10-01"`

  - `"google-managed-data-controls-2026-09-01"`

  - `"mcp-client-2026-11-21"`

  - `"platform-efs-attestation-2026-11-05"`

  - `"resumption-2026-10-08"`

  - `"thinking-display-titles-2026-12-01"`

  - `"user-profiles-billing-2026-10-01"`

### Returns

- `BetaExternalStorage object`

  A storage bucket in the organization's own cloud account. Anthropic writes
  inference data to it from each Workspace it is attached to.

  - `type: "external_storage"`

    default: external_storage

  - `id: string`

    The External Storage ID, which starts with `estrg_`. Through Claude Platform on AWS, storage whose `provider_config.type` is `aws` has its bucket ARN as its ID instead: `arn:<partition>:s3:::<bucket_name>`, where `<partition>` is the partition of the bucket's region.

  - `created_at: string`

    format: date-time

  - `display_name: string or null`

    Human-friendly display name. Null if none was set.

  - `provider_config: BetaAWSExternalStorageConfig or BetaGCPExternalStorageConfig`

    - `BetaAWSExternalStorageConfig object`

      An Amazon S3 bucket.

      - `type: "aws"`

        default: aws

      - `account_id: string`

        12-digit ID of the AWS account that owns the bucket.

      - `bucket_name: string`

        The bucket's name, without `s3://`.

      - `region: string`

        The bucket's AWS region.

    - `BetaGCPExternalStorageConfig object`

      A Google Cloud Storage bucket.

      - `type: "gcp"`

        default: gcp

      - `bucket_name: string`

        The bucket's name, without `gs://`.

      - `project_number: string`

        Number of the Google Cloud project that holds the bucket.

      - `region: string`

        The bucket's Google Cloud region.

  - `setup_template_version: string or null`

    The version of Anthropic's setup template, identified at activation from the IAM role names this storage uses. Null if no version was recorded, for example when the storage isn't activated yet or isn't on S3.

  - `status: BetaPendingConfigurationExternalStorageStatus or BetaAvailableExternalStorageStatus or BetaActiveExternalStorageStatus or BetaDrainingExternalStorageStatus`

    - `BetaPendingConfigurationExternalStorageStatus object`

      The storage isn't verified yet.

      - `type: "pending_configuration"`

        default: pending_configuration

    - `BetaAvailableExternalStorageStatus object`

      The storage is verified, no Workspace has it attached, and Anthropic doesn't use
      the bucket.

      - `type: "available"`

        default: available

      - `healthy: boolean`

        Whether the bucket passed its latest recorded check. It can stay `true` after the bucket stops working, so don't use it for monitoring.

      - `last_checked_at: string`

        When the bucket's latest recorded check ran, in RFC 3339 format.

        format: date-time

    - `BetaActiveExternalStorageStatus object`

      At least one Workspace has the storage attached.

      - `type: "active"`

        default: active

      - `healthy: boolean`

        Whether the bucket passed its latest recorded check. It can stay `true` after the bucket stops working, so don't use it for monitoring.

      - `last_checked_at: string`

        When the bucket's latest recorded check ran, in RFC 3339 format.

        format: date-time

    - `BetaDrainingExternalStorageStatus object`

      No Workspace has the storage attached. A Workspace can attach it again, unless
      `removal_started` is true.

      - `type: "draining"`

        default: draining

      - `healthy: boolean`

        Whether the bucket passed its latest recorded check. It can stay `true` after the bucket stops working, so don't use it for monitoring.

      - `last_checked_at: string`

        When the bucket's latest recorded check ran, in RFC 3339 format.

        format: date-time

      - `removal_started: boolean`

        True once a delete request has started removing this storage. Removal can't be undone: the storage can no longer be attached, and another delete request finishes the removal.

        default: false

  - `updated_at: string`

    format: date-time

  - `user_profile_id: string or null`

    The user profile the storage is bound to, or null.

### Errors

Any method can also return the general [HTTP errors](https://platform.claude.com/docs/en/api/errors?sdk=http).

Each code below is the value of `error.details.error_code` in the response body.

- `invalid_storage_arn` (HTTP status 400)

  On Claude Platform on AWS, the External Storage ID in the request is neither a bucket ARN nor an `estrg_` ID, or it is the `estrg_` ID of AWS storage. Identify AWS storage by its bucket ARN, `arn:<partition>:s3:::<bucket_name>`, which responses return as its `id`.

### Example

```bash
# EXTERNAL_STORAGE_ID holds the storage's estrg_ ID.
curl "https://api.anthropic.com/v1/organizations/external_storage/$EXTERNAL_STORAGE_ID" \
    -H 'anthropic-version: 2026-10-21' \
    -H 'anthropic-beta: efs-2026-10-01' \
    -H "Authorization: Bearer $ANTHROPIC_API_KEY"
```

#### Response (200)

```json
{
  "id": "estrg_01SDCCSbTxrXDpWc1phhtcfK",
  "created_at": "2024-10-30T23:58:27.427722Z",
  "display_name": "display_name",
  "provider_config": {
    "account_id": "111122223333",
    "bucket_name": "acme-safety-retention",
    "region": "us-east-1",
    "type": "aws"
  },
  "setup_template_version": "2",
  "status": {
    "type": "pending_configuration"
  },
  "type": "external_storage",
  "updated_at": "2024-10-30T23:58:27.427722Z",
  "user_profile_id": "uprof_01SDCCSbTxrXDpWc1phhtcfK"
}
```

### Example (Claude Platform on AWS)

```bash
# For AWS storage, EXTERNAL_STORAGE_ID must hold the bucket ARN, not an estrg_ ID.
curl "https://aws-external-anthropic.$AWS_REGION.api.aws/v1/organizations/external_storage/$EXTERNAL_STORAGE_ID" \
    -H 'anthropic-version: 2026-10-21' \
    -H 'anthropic-beta: efs-2026-10-01' \
    --aws-sigv4 "aws:amz:$AWS_REGION:aws-external-anthropic" \
    --user "$AWS_ACCESS_KEY_ID:$AWS_SECRET_ACCESS_KEY" \
    -H "x-amz-security-token: $AWS_SESSION_TOKEN" \
    -H "anthropic-workspace-id: $ANTHROPIC_AWS_WORKSPACE_ID"
```

## Update External Storage

**POST** `/v1/organizations/external_storage/{external_storage_id}`

Rename External Storage or clear its name. This works in any status.

### Path parameters

- `external_storage_id: string`

  The External Storage ID, which starts with `estrg_`. Through Claude Platform on AWS, storage whose `provider_config.type` is `aws` has its bucket ARN as its ID instead: `arn:<partition>:s3:::<bucket_name>`, where `<partition>` is the partition of the bucket's region.

### Headers

- `"anthropic-version": optional string`

  The version of the Claude API you want to use.

  Read more about [versioning and our version history](https://platform.claude.com/docs/en/api/versioning?sdk=http).

- `"anthropic-beta": array of AnthropicBeta`

  This endpoint is in beta: requests must send `efs-2026-10-01` in this header.

  - `string`

  - `"computer-use-2024-10-22"`

  - `"computer-use-2025-01-24"`

  - `"output-128k-2025-02-19"`

  - `"mcp-client-2025-04-04"`

  - `"mcp-client-2025-11-20"`

  - `"dev-full-thinking-2025-05-14"`

  - `"interleaved-thinking-2025-05-14"`

  - `"code-execution-2025-05-22"`

  - `"context-1m-2025-08-07"`

  - `"context-management-2025-06-27"`

  - `"model-context-window-exceeded-2025-08-26"`

  - `"fast-mode-2026-02-01"`

  - `"output-300k-2026-03-24"`

  - `"user-profiles-2026-03-24"`

  - `"user-profiles-2026-08-18"`

  - `"user-profiles-2026-09-04"`

  - `"advisor-tool-2026-03-01"`

  - `"managed-agents-2026-04-01"`

  - `"dreaming-2026-04-21"`

  - `"thinking-token-count-2026-05-13"`

  - `"server-side-fallback-2026-06-01"`

  - `"server-side-fallback-2026-07-01"`

  - `"fallback-credit-2026-06-01"`

  - `"fallback-credit-2026-07-01"`

  - `"agent-memory-2026-07-22"`

  - `"mid-conversation-tool-changes-2026-07-01"`

  - `"compact-2026-01-12"`

  - `"computer-use-2025-11-24"`

  - `"mcp-tunnels-2026-06-22"`

  - `"structured-outputs-2025-11-13"`

  - `"task-budgets-2026-03-13"`

  - `"thinking-display-updates-2026-08-18"`

  - `"mid-conversation-output-config-2026-07-01"`

  - `"thinking-binding-controls-2026-08-01"`

  - `"mid-conversation-system-clear-at-2026-08-21"`

  - `"compact-2026-09-04"`

  - `"inline-tools-2026-09-15"`

  - `"mcp-client-2026-09-15"`

  - `"ce-plugins-2026-09-01"`

  - `"spend-limit-reads-2026-09-26"`

  - `"telemetry-destinations-2026-08-11"`

  - `"webhooks-2026-10-07"`

  - `"admin-user-sign-out-2026-10-08"`

  - `"message-threads-2026-08-12"`

  - `"analytics-usage-cost-2026-08-24"`

  - `"experimental-claude-tag-2026-10-21"`

  - `"admin-ip-allowlist-2026-10-22"`

  - `"ce-claude-code-managed-settings-2026-10-06"`

  - `"ce-connectors-2026-09-16"`

  - `"ce-project-tags-2026-10-09"`

  - `"efs-2026-10-01"`

  - `"google-managed-data-controls-2026-09-01"`

  - `"mcp-client-2026-11-21"`

  - `"platform-efs-attestation-2026-11-05"`

  - `"resumption-2026-10-08"`

  - `"thinking-display-titles-2026-12-01"`

  - `"user-profiles-billing-2026-10-01"`

### Body parameters

- `display_name: string or null`

  Human-friendly display name. Send `null` to clear it.

  minLength: 1, maxLength: 255
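
Setting a name and clearing it need different JSON: a quoted string versus a bare `null`. A minimal sketch of building either body and applying the length limits locally follows. The helper name `build_update_body` and the sample name are hypothetical, and the escaping assumes the name has no control characters such as newlines.

```bash
# Hypothetical helper: prints the request body.
# With no argument it clears the name; with one argument it sets the name.
build_update_body() {
  if [ "$#" -eq 0 ]; then
    printf '{"display_name": null}\n'
    return 0
  fi
  # Apply minLength 1 and maxLength 255 before sending anything.
  if [ "${#1}" -lt 1 ] || [ "${#1}" -gt 255 ]; then
    echo 'display_name must be 1 to 255 characters' >&2
    return 1
  fi
  # Escape backslashes first, then quotes. Assumption: no control characters.
  escaped=$(printf '%s\n' "$1" | sed -e 's/\\/\\\\/g' -e 's/"/\\"/g')
  printf '{"display_name": "%s"}\n' "$escaped"
}

build_update_body 'Prod bucket'   # {"display_name": "Prod bucket"}
build_update_body                 # {"display_name": null}
```

An empty string is below the minimum length, so it is not a substitute for `null`.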

### Returns

- `BetaExternalStorage object`

  A storage bucket in the organization's own cloud account. Anthropic writes
  inference data to it from each Workspace it is attached to.

  - `type: "external_storage"`

    default: external_storage

  - `id: string`

    The External Storage ID, which starts with `estrg_`. Through Claude Platform on AWS, storage whose `provider_config.type` is `aws` has its bucket ARN as its ID instead: `arn:<partition>:s3:::<bucket_name>`, where `<partition>` is the partition of the bucket's region.

  - `created_at: string`

    format: date-time

  - `display_name: string or null`

    Human-friendly display name. Null if none was set.

  - `provider_config: BetaAWSExternalStorageConfig or BetaGCPExternalStorageConfig`

    - `BetaAWSExternalStorageConfig object`

      An Amazon S3 bucket.

      - `type: "aws"`

        default: aws

      - `account_id: string`

        12-digit ID of the AWS account that owns the bucket.

      - `bucket_name: string`

        The bucket's name, without `s3://`.

      - `region: string`

        The bucket's AWS region.

    - `BetaGCPExternalStorageConfig object`

      A Google Cloud Storage bucket.

      - `type: "gcp"`

        default: gcp

      - `bucket_name: string`

        The bucket's name, without `gs://`.

      - `project_number: string`

        Number of the Google Cloud project that holds the bucket.

      - `region: string`

        The bucket's Google Cloud region.

  - `setup_template_version: string or null`

    The version of Anthropic's setup template whose IAM role names matched the ones this storage used at activation. Null if no version was recorded, for example because the storage isn't activated yet or isn't on S3.

  - `status: BetaPendingConfigurationExternalStorageStatus or BetaAvailableExternalStorageStatus or BetaActiveExternalStorageStatus or BetaDrainingExternalStorageStatus`

    - `BetaPendingConfigurationExternalStorageStatus object`

      The storage isn't verified yet.

      - `type: "pending_configuration"`

        default: pending_configuration

    - `BetaAvailableExternalStorageStatus object`

      The storage is verified, no Workspace has it attached, and Anthropic doesn't use
      the bucket.

      - `type: "available"`

        default: available

      - `healthy: boolean`

        Whether the bucket passed its latest recorded check. It can stay `true` after the bucket stops working, so don't use it for monitoring.

      - `last_checked_at: string`

        When the bucket's latest recorded check ran, in RFC 3339 format.

        format: date-time

    - `BetaActiveExternalStorageStatus object`

      At least one Workspace has the storage attached.

      - `type: "active"`

        default: active

      - `healthy: boolean`

        Whether the bucket passed its latest recorded check. It can stay `true` after the bucket stops working, so don't use it for monitoring.

      - `last_checked_at: string`

        When the bucket's latest recorded check ran, in RFC 3339 format.

        format: date-time

    - `BetaDrainingExternalStorageStatus object`

      No Workspace has the storage attached. A Workspace can attach it again, unless
      `removal_started` is true.

      - `type: "draining"`

        default: draining

      - `healthy: boolean`

        Whether the bucket passed its latest recorded check. It can stay `true` after the bucket stops working, so don't use it for monitoring.

      - `last_checked_at: string`

        When the bucket's latest recorded check ran, in RFC 3339 format.

        format: date-time

      - `removal_started: boolean`

        True once a delete has started removing this storage. The removal can't be undone: the storage can no longer be attached, and another delete finishes the removal.

        default: false

  - `updated_at: string`

    format: date-time

  - `user_profile_id: string or null`

    The user profile the storage is bound to, or null.
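
The object above carries a `type` key at three levels (top level, `provider_config`, and `status`), so code that branches on the status has to read the nested one. A minimal sketch using only `tr` and `sed` follows. The helper name `status_type` and the shortened sample response are hypothetical, and the pattern relies on `status` containing no nested objects, as in the four variants listed above.

```bash
# Hypothetical helper: reads a storage object on stdin and prints status.type.
# Assumption: the status object has no nested objects.
status_type() {
  tr -d ' \n\r\t' | sed -n 's/.*"status":{[^}]*"type":"\([a-z_]*\)".*/\1/p'
}

# Shortened, hypothetical response.
response='{"provider_config": {"type": "aws"},
  "status": {"healthy": true, "type": "available"},
  "type": "external_storage"}'

printf '%s\n' "$response" | status_type   # available
```

Where `jq` is installed, `jq -r '.status.type'` reads the same field with a real JSON parser.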

### Errors

Any method can also return the general [HTTP errors](https://platform.claude.com/docs/en/api/errors?sdk=http).

Each code below is the value of `error.details.error_code` in the response body.

- `invalid_storage_arn` (HTTP status 400)

  On Claude Platform on AWS, the External Storage ID in the request is neither a bucket ARN nor an `estrg_` ID, or is the `estrg_` ID of AWS storage. Name AWS storage by its bucket ARN, `arn:<partition>:s3:::<bucket_name>`, which responses return as its `id`.

- `sandbox_egress_restricted` (HTTP status 403)

  The request came from a Claude sandbox with restricted network access, and such sandboxes aren't allowed to make it. Send it from outside the sandbox, or from a sandbox with unrestricted network access.
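
One way to act on these codes is to read `error.details.error_code` and branch on it, with a fallback for general HTTP errors that may not carry a code. In this sketch the helper names, the hint wording, and the shortened sample body are hypothetical.

```bash
# Hypothetical helper: reads an error body on stdin and prints its error_code, if any.
error_code() {
  tr -d ' \n\r\t' | sed -n 's/.*"error_code":"\([a-z_]*\)".*/\1/p'
}

# Hypothetical helper: maps a code to a short next step.
error_hint() {
  case $1 in
    invalid_storage_arn) echo 'use the bucket ARN as the ID' ;;
    sandbox_egress_restricted) echo 'send the request from outside the sandbox' ;;
    *) echo 'see the general HTTP errors' ;;
  esac
}

# Shortened, hypothetical error body.
body='{"error": {"details": {"error_code": "invalid_storage_arn"}}}'
error_hint "$(printf '%s\n' "$body" | error_code)"   # use the bucket ARN as the ID
```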

### Example

```bash
# Set a new display name; -d makes curl send a POST.
curl "https://api.anthropic.com/v1/organizations/external_storage/$EXTERNAL_STORAGE_ID" \
    -H 'Content-Type: application/json' \
    -H 'anthropic-version: 2026-10-21' \
    -H 'anthropic-beta: efs-2026-10-01' \
    -H "Authorization: Bearer $ANTHROPIC_API_KEY" \
    -d '{
          "display_name": "x"
        }'
```

#### Response (200)

```json
{
  "id": "estrg_01SDCCSbTxrXDpWc1phhtcfK",
  "created_at": "2024-10-30T23:58:27.427722Z",
  "display_name": "display_name",
  "provider_config": {
    "account_id": "111122223333",
    "bucket_name": "acme-safety-retention",
    "region": "us-east-1",
    "type": "aws"
  },
  "setup_template_version": "2",
  "status": {
    "type": "pending_configuration"
  },
  "type": "external_storage",
  "updated_at": "2024-10-30T23:58:27.427722Z",
  "user_profile_id": "uprof_01SDCCSbTxrXDpWc1phhtcfK"
}
```

### Example (Claude Platform on AWS)

```bash
# For AWS storage, EXTERNAL_STORAGE_ID is the bucket ARN; curl signs the request with SigV4.
curl "https://aws-external-anthropic.$AWS_REGION.api.aws/v1/organizations/external_storage/$EXTERNAL_STORAGE_ID" \
    -H 'Content-Type: application/json' \
    -H 'anthropic-version: 2026-10-21' \
    -H 'anthropic-beta: efs-2026-10-01' \
    --aws-sigv4 "aws:amz:$AWS_REGION:aws-external-anthropic" \
    --user "$AWS_ACCESS_KEY_ID:$AWS_SECRET_ACCESS_KEY" \
    -H "x-amz-security-token: $AWS_SESSION_TOKEN" \
    -H "anthropic-workspace-id: $ANTHROPIC_AWS_WORKSPACE_ID" \
    -d '{
          "display_name": "x"
        }'
```

## Delete External Storage

**DELETE** `/v1/organizations/external_storage/{external_storage_id}`

Delete External Storage. Storage that is pending configuration, available, or active
but never attached is deleted immediately, unless an Enterprise Frontier Safeguards workspace
policy lists it. For other storage, the request returns a 400 that says what to do next.
For `draining` storage, that 400 can mean this delete started a removal that can't be undone.
To check, get the storage: if `status.removal_started` is true, delete it again later to finish.
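
The delete-then-check sequence can be sketched as follows. The helper names and the outcome words (`deleted`, `retry_later`, `blocked`) are hypothetical, and the sketch assumes the storage can be read with a `GET` on the same path.

```bash
# Hypothetical helper: sends method $1 to storage $2 and prints the response body.
# Assumption: GET on this path returns the storage object.
storage_api() {
  curl -sS -X "$1" "https://api.anthropic.com/v1/organizations/external_storage/$2" \
    -H 'anthropic-version: 2026-10-21' \
    -H 'anthropic-beta: efs-2026-10-01' \
    -H "Authorization: Bearer $ANTHROPIC_API_KEY"
}

# Hypothetical helper: prints deleted, retry_later, or blocked.
delete_storage() {
  body=$(storage_api DELETE "$1")
  if printf '%s\n' "$body" | grep -Eq '"type": *"external_storage_deleted"'; then
    echo deleted
    return 0
  fi
  # On draining storage, an in-use error may mean this delete started a removal.
  if printf '%s\n' "$body" | grep -Eq '"error_code": *"external_storage_in_use"'; then
    current=$(storage_api GET "$1")
    if printf '%s\n' "$current" | grep -Eq '"removal_started": *true'; then
      echo retry_later
      return 0
    fi
  fi
  # Any other error: pass the body on so its message can be read.
  printf '%s\n' "$body" >&2
  echo blocked
}
```

Call it as `delete_storage "$EXTERNAL_STORAGE_ID"`, and run it again later if it prints `retry_later`.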

### Path parameters

- `external_storage_id: string`

  The External Storage ID, which starts with `estrg_`. Through Claude Platform on AWS, storage whose `provider_config.type` is `aws` has its bucket ARN as its ID instead: `arn:<partition>:s3:::<bucket_name>`, where `<partition>` is the partition of the bucket's region.
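
The ARN form of the ID can be derived from the bucket's name and region. In this sketch the helper name is hypothetical, and the mapping covers only the standard, China, and GovCloud AWS partitions; this page doesn't say which partitions Anthropic supports.

```bash
# Hypothetical helper: prints arn:<partition>:s3:::<bucket_name> for region $1 and bucket $2.
# Assumption: only these three partitions are relevant.
storage_arn() {
  case $1 in
    cn-*) partition=aws-cn ;;
    us-gov-*) partition=aws-us-gov ;;
    *) partition=aws ;;
  esac
  printf 'arn:%s:s3:::%s\n' "$partition" "$2"
}

storage_arn us-east-1 acme-safety-retention   # arn:aws:s3:::acme-safety-retention
```

When a previous response is available, reusing its `id` avoids computing the partition.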

### Headers

- `"anthropic-version": optional string`

  The version of the Claude API you want to use.

  Read more about versioning and our version history [here](https://platform.claude.com/docs/en/api/versioning?sdk=http).

- `"anthropic-beta": array of AnthropicBeta`

  This endpoint is in beta: requests must send `efs-2026-10-01` in this header.

  - `string`

  - `"computer-use-2024-10-22"`

  - `"computer-use-2025-01-24"`

  - `"output-128k-2025-02-19"`

  - `"mcp-client-2025-04-04"`

  - `"mcp-client-2025-11-20"`

  - `"dev-full-thinking-2025-05-14"`

  - `"interleaved-thinking-2025-05-14"`

  - `"code-execution-2025-05-22"`

  - `"context-1m-2025-08-07"`

  - `"context-management-2025-06-27"`

  - `"model-context-window-exceeded-2025-08-26"`

  - `"fast-mode-2026-02-01"`

  - `"output-300k-2026-03-24"`

  - `"user-profiles-2026-03-24"`

  - `"user-profiles-2026-08-18"`

  - `"user-profiles-2026-09-04"`

  - `"advisor-tool-2026-03-01"`

  - `"managed-agents-2026-04-01"`

  - `"dreaming-2026-04-21"`

  - `"thinking-token-count-2026-05-13"`

  - `"server-side-fallback-2026-06-01"`

  - `"server-side-fallback-2026-07-01"`

  - `"fallback-credit-2026-06-01"`

  - `"fallback-credit-2026-07-01"`

  - `"agent-memory-2026-07-22"`

  - `"mid-conversation-tool-changes-2026-07-01"`

  - `"compact-2026-01-12"`

  - `"computer-use-2025-11-24"`

  - `"mcp-tunnels-2026-06-22"`

  - `"structured-outputs-2025-11-13"`

  - `"task-budgets-2026-03-13"`

  - `"thinking-display-updates-2026-08-18"`

  - `"mid-conversation-output-config-2026-07-01"`

  - `"thinking-binding-controls-2026-08-01"`

  - `"mid-conversation-system-clear-at-2026-08-21"`

  - `"compact-2026-09-04"`

  - `"inline-tools-2026-09-15"`

  - `"mcp-client-2026-09-15"`

  - `"ce-plugins-2026-09-01"`

  - `"spend-limit-reads-2026-09-26"`

  - `"telemetry-destinations-2026-08-11"`

  - `"webhooks-2026-10-07"`

  - `"admin-user-sign-out-2026-10-08"`

  - `"message-threads-2026-08-12"`

  - `"analytics-usage-cost-2026-08-24"`

  - `"experimental-claude-tag-2026-10-21"`

  - `"admin-ip-allowlist-2026-10-22"`

  - `"ce-claude-code-managed-settings-2026-10-06"`

  - `"ce-connectors-2026-09-16"`

  - `"ce-project-tags-2026-10-09"`

  - `"efs-2026-10-01"`

  - `"google-managed-data-controls-2026-09-01"`

  - `"mcp-client-2026-11-21"`

  - `"platform-efs-attestation-2026-11-05"`

  - `"resumption-2026-10-08"`

  - `"thinking-display-titles-2026-12-01"`

  - `"user-profiles-billing-2026-10-01"`

### Returns

- `BetaDeletedExternalStorage object`

  - `type: "external_storage_deleted"`

    default: external_storage_deleted

  - `external_storage_id: string`

    The External Storage ID, which starts with `estrg_`. Through Claude Platform on AWS, storage whose `provider_config.type` is `aws` has its bucket ARN as its ID instead: `arn:<partition>:s3:::<bucket_name>`, where `<partition>` is the partition of the bucket's region.

  - `id: string`

    **Deprecated**: Use `external_storage_id` instead; `id` always has the same value.

    The External Storage ID, which starts with `estrg_`. Through Claude Platform on AWS, storage whose `provider_config.type` is `aws` has its bucket ARN as its ID instead: `arn:<partition>:s3:::<bucket_name>`, where `<partition>` is the partition of the bucket's region.

### Errors

Any method can also return the general [HTTP errors](https://platform.claude.com/docs/en/api/errors?sdk=http).

Each code below is the value of `error.details.error_code` in the response body.

- `external_storage_in_use` (HTTP status 400)

  The External Storage is `active` or `draining`, so this delete didn't remove it. The error's `message` says what to do next. For `draining` storage, this delete may have started a removal that can't be undone: get the storage and read `status.removal_started`.

- `external_storage_in_workspace_policy` (HTTP status 400)

  The External Storage can't be deleted while an Enterprise Frontier Safeguards workspace policy lists it as allowed storage.

- `invalid_storage_arn` (HTTP status 400)

  On Claude Platform on AWS, the External Storage ID in the request is neither a bucket ARN nor an `estrg_` ID, or is the `estrg_` ID of AWS storage. Name AWS storage by its bucket ARN, `arn:<partition>:s3:::<bucket_name>`, which responses return as its `id`.

- `sandbox_egress_restricted` (HTTP status 403)

  The request came from a Claude sandbox with restricted network access, and such sandboxes aren't allowed to make it. Send it from outside the sandbox, or from a sandbox with unrestricted network access.

### Example

```bash
curl "https://api.anthropic.com/v1/organizations/external_storage/$EXTERNAL_STORAGE_ID" \
    -X DELETE \
    -H 'anthropic-version: 2026-10-21' \
    -H 'anthropic-beta: efs-2026-10-01' \
    -H "Authorization: Bearer $ANTHROPIC_API_KEY"
```

#### Response (200)

```json
{
  "id": "estrg_01SDCCSbTxrXDpWc1phhtcfK",
  "external_storage_id": "estrg_01SDCCSbTxrXDpWc1phhtcfK",
  "type": "external_storage_deleted"
}
```

### Example (Claude Platform on AWS)

```bash
# For AWS storage, EXTERNAL_STORAGE_ID is the bucket ARN; curl signs the request with SigV4.
curl "https://aws-external-anthropic.$AWS_REGION.api.aws/v1/organizations/external_storage/$EXTERNAL_STORAGE_ID" \
    -X DELETE \
    -H 'anthropic-version: 2026-10-21' \
    -H 'anthropic-beta: efs-2026-10-01' \
    --aws-sigv4 "aws:amz:$AWS_REGION:aws-external-anthropic" \
    --user "$AWS_ACCESS_KEY_ID:$AWS_SECRET_ACCESS_KEY" \
    -H "x-amz-security-token: $AWS_SESSION_TOKEN" \
    -H "anthropic-workspace-id: $ANTHROPIC_AWS_WORKSPACE_ID"
```

## Activate External Storage

**POST** `/v1/organizations/external_storage/{external_storage_id}/activate`

Verify pending External Storage and make it available. Storage that is
already available, active, or draining is returned unchanged, and no check
runs.

### Path parameters

- `external_storage_id: string`

  The External Storage ID, which starts with `estrg_`. Through Claude Platform on AWS, storage whose `provider_config.type` is `aws` has its bucket ARN as its ID instead: `arn:<partition>:s3:::<bucket_name>`, where `<partition>` is the partition of the bucket's region.

### Headers

- `"anthropic-version": optional string`

  The version of the Claude API you want to use.

  Read more about versioning and our version history [here](https://platform.claude.com/docs/en/api/versioning?sdk=http).

- `"anthropic-beta": array of AnthropicBeta`

  This endpoint is in beta: requests must send `efs-2026-10-01` in this header.

  - `string`

  - `"computer-use-2024-10-22"`

  - `"computer-use-2025-01-24"`

  - `"output-128k-2025-02-19"`

  - `"mcp-client-2025-04-04"`

  - `"mcp-client-2025-11-20"`

  - `"dev-full-thinking-2025-05-14"`

  - `"interleaved-thinking-2025-05-14"`

  - `"code-execution-2025-05-22"`

  - `"context-1m-2025-08-07"`

  - `"context-management-2025-06-27"`

  - `"model-context-window-exceeded-2025-08-26"`

  - `"fast-mode-2026-02-01"`

  - `"output-300k-2026-03-24"`

  - `"user-profiles-2026-03-24"`

  - `"user-profiles-2026-08-18"`

  - `"user-profiles-2026-09-04"`

  - `"advisor-tool-2026-03-01"`

  - `"managed-agents-2026-04-01"`

  - `"dreaming-2026-04-21"`

  - `"thinking-token-count-2026-05-13"`

  - `"server-side-fallback-2026-06-01"`

  - `"server-side-fallback-2026-07-01"`

  - `"fallback-credit-2026-06-01"`

  - `"fallback-credit-2026-07-01"`

  - `"agent-memory-2026-07-22"`

  - `"mid-conversation-tool-changes-2026-07-01"`

  - `"compact-2026-01-12"`

  - `"computer-use-2025-11-24"`

  - `"mcp-tunnels-2026-06-22"`

  - `"structured-outputs-2025-11-13"`

  - `"task-budgets-2026-03-13"`

  - `"thinking-display-updates-2026-08-18"`

  - `"mid-conversation-output-config-2026-07-01"`

  - `"thinking-binding-controls-2026-08-01"`

  - `"mid-conversation-system-clear-at-2026-08-21"`

  - `"compact-2026-09-04"`

  - `"inline-tools-2026-09-15"`

  - `"mcp-client-2026-09-15"`

  - `"ce-plugins-2026-09-01"`

  - `"spend-limit-reads-2026-09-26"`

  - `"telemetry-destinations-2026-08-11"`

  - `"webhooks-2026-10-07"`

  - `"admin-user-sign-out-2026-10-08"`

  - `"message-threads-2026-08-12"`

  - `"analytics-usage-cost-2026-08-24"`

  - `"experimental-claude-tag-2026-10-21"`

  - `"admin-ip-allowlist-2026-10-22"`

  - `"ce-claude-code-managed-settings-2026-10-06"`

  - `"ce-connectors-2026-09-16"`

  - `"ce-project-tags-2026-10-09"`

  - `"efs-2026-10-01"`

  - `"google-managed-data-controls-2026-09-01"`

  - `"mcp-client-2026-11-21"`

  - `"platform-efs-attestation-2026-11-05"`

  - `"resumption-2026-10-08"`

  - `"thinking-display-titles-2026-12-01"`

  - `"user-profiles-billing-2026-10-01"`

### Returns

- `BetaExternalStorage object`

  A storage bucket in the organization's own cloud account. Anthropic writes
  inference data to it from each Workspace it is attached to.

  - `type: "external_storage"`

    default: external_storage

  - `id: string`

    The External Storage ID, which starts with `estrg_`. Through Claude Platform on AWS, storage whose `provider_config.type` is `aws` has its bucket ARN as its ID instead: `arn:<partition>:s3:::<bucket_name>`, where `<partition>` is the partition of the bucket's region.

  - `created_at: string`

    format: date-time

  - `display_name: string or null`

    Human-friendly display name. Null if none was set.

  - `provider_config: BetaAWSExternalStorageConfig or BetaGCPExternalStorageConfig`

    - `BetaAWSExternalStorageConfig object`

      An Amazon S3 bucket.

      - `type: "aws"`

        default: aws

      - `account_id: string`

        12-digit ID of the AWS account that owns the bucket.

      - `bucket_name: string`

        The bucket's name, without `s3://`.

      - `region: string`

        The bucket's AWS region.

    - `BetaGCPExternalStorageConfig object`

      A Google Cloud Storage bucket.

      - `type: "gcp"`

        default: gcp

      - `bucket_name: string`

        The bucket's name, without `gs://`.

      - `project_number: string`

        Number of the Google Cloud project that holds the bucket.

      - `region: string`

        The bucket's Google Cloud region.

  - `setup_template_version: string or null`

    The version of Anthropic's setup template whose IAM role names matched the ones this storage used at activation. Null if no version was recorded, for example because the storage isn't activated yet or isn't on S3.

  - `status: BetaPendingConfigurationExternalStorageStatus or BetaAvailableExternalStorageStatus or BetaActiveExternalStorageStatus or BetaDrainingExternalStorageStatus`

    - `BetaPendingConfigurationExternalStorageStatus object`

      The storage isn't verified yet.

      - `type: "pending_configuration"`

        default: pending_configuration

    - `BetaAvailableExternalStorageStatus object`

      The storage is verified, no Workspace has it attached, and Anthropic doesn't use
      the bucket.

      - `type: "available"`

        default: available

      - `healthy: boolean`

        Whether the bucket passed its latest recorded check. It can stay `true` after the bucket stops working, so don't use it for monitoring.

      - `last_checked_at: string`

        When the bucket's latest recorded check ran, in RFC 3339 format.

        format: date-time

    - `BetaActiveExternalStorageStatus object`

      At least one Workspace has the storage attached.

      - `type: "active"`

        default: active

      - `healthy: boolean`

        Whether the bucket passed its latest recorded check. It can stay `true` after the bucket stops working, so don't use it for monitoring.

      - `last_checked_at: string`

        When the bucket's latest recorded check ran, in RFC 3339 format.

        format: date-time

    - `BetaDrainingExternalStorageStatus object`

      No Workspace has the storage attached. A Workspace can attach it again, unless
      `removal_started` is true.

      - `type: "draining"`

        default: draining

      - `healthy: boolean`

        Whether the bucket passed its latest recorded check. It can stay `true` after the bucket stops working, so don't use it for monitoring.

      - `last_checked_at: string`

        When the bucket's latest recorded check ran, in RFC 3339 format.

        format: date-time

      - `removal_started: boolean`

        True once a delete has started removing this storage. The removal can't be undone: the storage can no longer be attached, and another delete finishes the removal.

        default: false

  - `updated_at: string`

    format: date-time

  - `user_profile_id: string or null`

    The user profile the storage is bound to, or null.

### Errors

Any method can also return the general [HTTP errors](https://platform.claude.com/docs/en/api/errors?sdk=http).

Each code below is the value of `error.details.error_code` in the response body.

- `grant_required` (HTTP status 400)

  Anthropic has not approved External Storage for the organization, for the Workspace, or (for storage bound to a user profile) for that user profile. Contact your Anthropic account team.

- `invalid_storage_arn` (HTTP status 400)

  On Claude Platform on AWS, the External Storage ID in the request is neither a bucket ARN nor an `estrg_` ID, or is the `estrg_` ID of AWS storage. Name AWS storage by its bucket ARN, `arn:<partition>:s3:::<bucket_name>`, which responses return as its `id`.

- `organization_not_eligible` (HTTP status 400)

  The feature isn't offered to this organization. The error's `message` names the kind of organization or, when it names none, says to contact your Anthropic account team.

- `provider_not_allowed` (HTTP status 400)

  The request can't use External Storage on this cloud provider. The error's `message` says why.

- `storage_verification_failed` (HTTP status 400)

  The External Storage failed verification, so the request changed nothing. `failed_checks` lists what to fix.

- `user_profile_not_found` (HTTP status 400)

  The request depends on a user profile that does not exist in the organization or is no longer active. The request either names this user profile by ID, or names a resource, such as an External Key, that is bound to it.

- `sandbox_egress_restricted` (HTTP status 403)

  The request came from a Claude sandbox with restricted network access, and such sandboxes aren't allowed to make it. Send it from outside the sandbox, or from a sandbox with unrestricted network access.

- `authorization_check_unavailable` (HTTP status 503)

  One of the organization's approvals from Anthropic was temporarily unreadable, so the request changed nothing. Retry the request, waiting for the `Retry-After` delay first if the response includes one.
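
Of these errors, only the 503 calls for a plain retry. A minimal sketch of honoring `Retry-After` follows. The helper names, the three-attempt limit, and the 5-second fallback are hypothetical, and only the seconds form of `Retry-After` is parsed.

```bash
# Hypothetical helper: activates storage $1, saves headers to file $2,
# discards the body, and prints the HTTP status code.
send_activate() {
  curl -sS -o /dev/null -D "$2" -w '%{http_code}' -X POST \
    "https://api.anthropic.com/v1/organizations/external_storage/$1/activate" \
    -H 'Content-Length: 0' \
    -H 'anthropic-version: 2026-10-21' \
    -H 'anthropic-beta: efs-2026-10-01' \
    -H "Authorization: Bearer $ANTHROPIC_API_KEY"
}

# Prints Retry-After in seconds from header file $1.
# Assumption: wait 5 seconds when the header is missing or is an HTTP date.
retry_delay() {
  delay=$(tr -d '\r' < "$1" | sed -n 's/^[Rr]etry-[Aa]fter: *\([0-9][0-9]*\) *$/\1/p' | tail -n 1)
  echo "${delay:-5}"
}

# Retries only on 503, up to three attempts (assumed limit), and prints the final status.
activate_with_retry() {
  headers=$(mktemp)
  attempt=1
  while :; do
    http_status=$(send_activate "$1" "$headers")
    if [ "$http_status" != 503 ] || [ "$attempt" -ge 3 ]; then
      break
    fi
    sleep "$(retry_delay "$headers")"
    attempt=$((attempt + 1))
  done
  rm -f "$headers"
  echo "$http_status"
}
```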

### Example

```bash
# Activation takes no request body.
curl "https://api.anthropic.com/v1/organizations/external_storage/$EXTERNAL_STORAGE_ID/activate" \
    -X POST \
    -H 'Content-Length: 0' \
    -H 'anthropic-version: 2026-10-21' \
    -H 'anthropic-beta: efs-2026-10-01' \
    -H "Authorization: Bearer $ANTHROPIC_API_KEY"
```

#### Response (200)

```json
{
  "id": "estrg_01SDCCSbTxrXDpWc1phhtcfK",
  "created_at": "2024-10-30T23:58:27.427722Z",
  "display_name": "display_name",
  "provider_config": {
    "account_id": "111122223333",
    "bucket_name": "acme-safety-retention",
    "region": "us-east-1",
    "type": "aws"
  },
  "setup_template_version": "2",
  "status": {
    "type": "pending_configuration"
  },
  "type": "external_storage",
  "updated_at": "2024-10-30T23:58:27.427722Z",
  "user_profile_id": "uprof_01SDCCSbTxrXDpWc1phhtcfK"
}
```

### Example (Claude Platform on AWS)

```bash
# For AWS storage, EXTERNAL_STORAGE_ID is the bucket ARN; curl signs the request with SigV4.
curl "https://aws-external-anthropic.$AWS_REGION.api.aws/v1/organizations/external_storage/$EXTERNAL_STORAGE_ID/activate" \
    -X POST \
    -H 'anthropic-version: 2026-10-21' \
    -H 'anthropic-beta: efs-2026-10-01' \
    --aws-sigv4 "aws:amz:$AWS_REGION:aws-external-anthropic" \
    --user "$AWS_ACCESS_KEY_ID:$AWS_SECRET_ACCESS_KEY" \
    -H "x-amz-security-token: $AWS_SESSION_TOKEN" \
    -H "anthropic-workspace-id: $ANTHROPIC_AWS_WORKSPACE_ID"
```

## Domain types

### Beta Active External Storage Status

- `BetaActiveExternalStorageStatus object`

  At least one Workspace has the storage attached.

  - `type: "active"`

    default: active

  - `healthy: boolean`

    Whether the bucket passed its latest recorded check. It can stay `true` after the bucket stops working, so don't use it for monitoring.

  - `last_checked_at: string`

    When the bucket's latest recorded check ran, in RFC 3339 format.

    format: date-time

### Beta Available External Storage Status

- `BetaAvailableExternalStorageStatus object`

  The storage is verified, no Workspace has it attached, and Anthropic doesn't use
  the bucket.

  - `type: "available"`

    default: available

  - `healthy: boolean`

    Whether the bucket passed its latest recorded check. It can stay `true` after the bucket stops working, so don't use it for monitoring.

  - `last_checked_at: string`

    When the bucket's latest recorded check ran, in RFC 3339 format.

    format: date-time

### Beta AWS External Storage Config

- `BetaAWSExternalStorageConfig object`

  An Amazon S3 bucket.

  - `type: "aws"`

    default: aws

  - `account_id: string`

    12-digit ID of the AWS account that owns the bucket.

  - `bucket_name: string`

    The bucket's name, without `s3://`.

  - `region: string`

    The bucket's AWS region.

### Beta AWS External Storage Config Param

- `BetaAWSExternalStorageConfigParam object`

  An Amazon S3 bucket.

  - `type: "aws"`

  - `account_id: string`

    12-digit ID of the AWS account that owns the bucket.

  - `bucket_name: string`

    The bucket's name, without `s3://`: 3 to 63 lower-case letters, digits and hyphens, starting and ending with a letter or digit.

  - `region: string`

    The bucket's AWS region. Activating the storage fails if Anthropic can't use buckets in that region.
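
The format rules for `account_id` and `bucket_name` can be checked locally before building the object. In this sketch the helper name is hypothetical and the sample values come from the example responses. The region is passed through unchecked, since an unusable region fails at activation.

```bash
# Hypothetical helper: prints an AWS config object for account $1, bucket $2, region $3.
aws_config() {
  # account_id: exactly 12 digits.
  if ! printf '%s\n' "$1" | LC_ALL=C grep -Eq '^[0-9]{12}$'; then
    echo 'invalid account_id' >&2
    return 1
  fi
  # bucket_name: 3 to 63 characters, letter or digit at both ends, no s3:// prefix.
  if ! printf '%s\n' "$2" | LC_ALL=C grep -Eq '^[a-z0-9][a-z0-9-]{1,61}[a-z0-9]$'; then
    echo 'invalid bucket_name' >&2
    return 1
  fi
  printf '{"type": "aws", "account_id": "%s", "bucket_name": "%s", "region": "%s"}\n' \
    "$1" "$2" "$3"
}

aws_config 111122223333 acme-safety-retention us-east-1
```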

### Beta Deleted External Storage

- `BetaDeletedExternalStorage object`

  - `type: "external_storage_deleted"`

    default: external_storage_deleted

  - `external_storage_id: string`

    The External Storage ID, which starts with `estrg_`. Through Claude Platform on AWS, storage whose `provider_config.type` is `aws` has its bucket ARN as its ID instead: `arn:<partition>:s3:::<bucket_name>`, where `<partition>` is the partition of the bucket's region.

  - `id: string`

    **Deprecated**: Use `external_storage_id` instead; `id` always has the same value.

    The External Storage ID, which starts with `estrg_`. Through Claude Platform on AWS, storage whose `provider_config.type` is `aws` has its bucket ARN as its ID instead: `arn:<partition>:s3:::<bucket_name>`, where `<partition>` is the partition of the bucket's region.

### Beta Draining External Storage Status

- `BetaDrainingExternalStorageStatus object`

  No Workspace has the storage attached. A Workspace can attach it again, unless
  `removal_started` is true.

  - `type: "draining"`

    default: draining

  - `healthy: boolean`

    Whether the bucket passed its latest recorded check. It can stay `true` after the bucket stops working, so don't use it for monitoring.

  - `last_checked_at: string`

    When the bucket's latest recorded check ran, in RFC 3339 format.

    format: date-time

  - `removal_started: boolean`

    True once a delete has started removing this storage. The removal can't be undone: the storage can no longer be attached, and another delete finishes the removal.

    default: false
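
The reattach rule for draining storage reduces to a check on two fields. A minimal sketch follows; the helper name and the shortened status object are hypothetical.

```bash
# Hypothetical helper: reads a status object on stdin.
# Succeeds only for draining storage whose removal has not started.
can_reattach() {
  json=$(tr -d ' \n\r\t')
  case $json in
    *'"removal_started":true'*) return 1 ;;
    *'"type":"draining"'*) return 0 ;;
    *) return 1 ;;
  esac
}

# Shortened, hypothetical status object.
if printf '%s\n' '{"type": "draining", "removal_started": false}' | can_reattach; then
  echo 'a Workspace can attach it again'
fi
```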

### Beta External Storage

- `BetaExternalStorage object`

  A storage bucket in the organization's own cloud account. Anthropic writes
  inference data to it from each Workspace it is attached to.

  - `type: "external_storage"`

    default: external_storage

  - `id: string`

    The External Storage ID, which starts with `estrg_`. Through Claude Platform on AWS, storage whose `provider_config.type` is `aws` has its bucket ARN as its ID instead: `arn:<partition>:s3:::<bucket_name>`, where `<partition>` is the partition of the bucket's region.

  - `created_at: string`

    format: date-time

  - `display_name: string or null`

    Human-friendly display name. Null if none was set.

  - `provider_config: BetaAWSExternalStorageConfig or BetaGCPExternalStorageConfig`

    - `BetaAWSExternalStorageConfig object`

      An Amazon S3 bucket.

      - `type: "aws"`

        default: aws

      - `account_id: string`

        12-digit ID of the AWS account that owns the bucket.

      - `bucket_name: string`

        The bucket's name, without `s3://`.

      - `region: string`

        The bucket's AWS region.

    - `BetaGCPExternalStorageConfig object`

      A Google Cloud Storage bucket.

      - `type: "gcp"`

        default: gcp

      - `bucket_name: string`

        The bucket's name, without `gs://`.

      - `project_number: string`

        Number of the Google Cloud project that holds the bucket.

      - `region: string`

        The bucket's Google Cloud region.

  - `setup_template_version: string or null`

    The version of Anthropic's setup template whose IAM role names matched the ones this storage used at activation. Null if no version was recorded, for example because the storage isn't activated yet or isn't on S3.

  - `status: BetaPendingConfigurationExternalStorageStatus or BetaAvailableExternalStorageStatus or BetaActiveExternalStorageStatus or BetaDrainingExternalStorageStatus`

    - `BetaPendingConfigurationExternalStorageStatus object`

      The storage isn't verified yet.

      - `type: "pending_configuration"`

        default: pending_configuration

    - `BetaAvailableExternalStorageStatus object`

      The storage is verified, no Workspace has it attached, and Anthropic doesn't use
      the bucket.

      - `type: "available"`

        default: available

      - `healthy: boolean`

        Whether the bucket passed its latest recorded check. It can stay `true` after the bucket stops working, so don't use it for monitoring.

      - `last_checked_at: string`

        When the bucket's latest recorded check ran, in RFC 3339 format.

        format: date-time

    - `BetaActiveExternalStorageStatus object`

      At least one Workspace has the storage attached.

      - `type: "active"`

        default: active

      - `healthy: boolean`

        Whether the bucket passed its latest recorded check. It can stay `true` after the bucket stops working, so don't use it for monitoring.

      - `last_checked_at: string`

        When the bucket's latest recorded check ran, in RFC 3339 format.

        format: date-time

    - `BetaDrainingExternalStorageStatus object`

      No Workspace has the storage attached. A Workspace can attach it again, unless
      `removal_started` is true.

      - `type: "draining"`

        default: draining

      - `healthy: boolean`

        Whether the bucket passed its latest recorded check. It can stay `true` after the bucket stops working, so don't use it for monitoring.

      - `last_checked_at: string`

        When the bucket's latest recorded check ran, in RFC 3339 format.

        format: date-time

      - `removal_started: boolean`

        True once a delete has started removing this storage. The removal can't be undone: the storage can no longer be attached, and another delete finishes the removal.

        default: false

  - `updated_at: string`

    format: date-time

  - `user_profile_id: string or null`

    The user profile the storage is bound to, or null.

### Beta External Storage Failed Check

- `BetaExternalStorageFailedCheck object`

  One check that failed during an External Storage's verification.

  - `check: "already_registered" or "assume_role" or "bucket_empty" or 33 more`

    Name of the check that failed, such as `versioning`, for code to branch on. New names may be added; `other` is a check this API does not name. The value is a name with no data of its own.

    - `"already_registered"`

    - `"assume_role"`

    - `"bucket_empty"`

    - `"bucket_not_confirmed"`

    - `"bucket_policy"`

    - `"bucket_settings"`

    - `"default_encryption"`

    - `"deletion_policy"`

    - `"encryption"`

    - `"grant_mismatch"`

    - `"key_usable"`

    - `"kms_key_refused"`

    - `"lifecycle_no_archive"`

    - `"lifecycle_rules"`

    - `"lifecycle_template"`

    - `"location_mismatch"`

    - `"object_lock"`

    - `"other"`

    - `"ownership_enforced"`

    - `"probe_failed"`

    - `"probe_object"`

    - `"probe_storage_class"`

    - `"public_access_block"`

    - `"region"`

    - `"replication"`

    - `"request_metrics"`

    - `"request_payment"`

    - `"transcripts_support"`

    - `"trust_ingest_role"`

    - `"trust_maintenance_role"`

    - `"trust_media_erasure_role"`

    - `"trust_read_role"`

    - `"trust_transcripts_role"`

    - `"trust_transcripts_verify_role"`

    - `"trust_verify_role"`

    - `"versioning"`

  - `message: string`

    What failed and how to fix it, in plain words.

  - `role: "ingest" or "maintenance" or "media_erasure" or 4 more or null`

    The part of your access grant that the check is about, such as `ingest`: on AWS, one of the IAM roles your setup created; on Google Cloud, the grant to one of Anthropic's service accounts. `null` when the check is not about a specific role or grant. New names may be added. The value is only a name and carries no data of its own.

    - `"ingest"`

    - `"maintenance"`

    - `"media_erasure"`

    - `"read"`

    - `"transcripts"`

    - `"transcripts_verify"`

    - `"verify"`
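
Because new `check` and `role` names may be added, code that branches on them needs a fallback. A minimal sketch, assuming each failed check is a parsed `dict`; the `HANDLED_CHECKS` set and both function names are hypothetical.

```python
# Hypothetical: the checks this client has dedicated handling for.
HANDLED_CHECKS = {"versioning", "bucket_policy", "object_lock"}


def route_failed_check(failed: dict) -> str:
    """Return the check name to branch on, or "other" if it isn't handled."""
    check = failed["check"]
    # Names added later fall through to the same path as "other".
    return check if check in HANDLED_CHECKS else "other"


def describe_failed_check(failed: dict) -> str:
    """Build one readable line from check, role and message."""
    label = failed["check"]
    # role is null (None) when the check isn't about a role or grant.
    if failed["role"] is not None:
        label = f"{label} ({failed['role']})"
    return f"{label}: {failed['message']}"
```

The sketch branches on `check` and only displays `message`, since `message` is written in plain words for people.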

### Beta External Storage In Use Error Details

- `BetaExternalStorageInUseErrorDetails object`

  - `error_code: "external_storage_in_use"`

### Beta External Storage In Workspace Policy Error Details

- `BetaExternalStorageInWorkspacePolicyErrorDetails object`

  - `error_code: "external_storage_in_workspace_policy"`

### Beta External Storage Not Available Error Details

- `BetaExternalStorageNotAvailableErrorDetails object`

  - `error_code: "external_storage_not_available"`

### Beta GCP External Storage Config

- `BetaGCPExternalStorageConfig object`

  A Google Cloud Storage bucket.

  - `type: "gcp"`

    default: gcp

  - `bucket_name: string`

    The bucket's name, without `gs://`.

  - `project_number: string`

    Project number (not project ID) of the Google Cloud project that holds the bucket.

  - `region: string`

    The bucket's Google Cloud region.

### Beta GCP External Storage Config Param

- `BetaGCPExternalStorageConfigParam object`

  A Google Cloud Storage bucket.

  - `type: "gcp"`

  - `bucket_name: string`

    The bucket's name, without `gs://`: 3 to 63 lowercase letters, digits and hyphens, starting and ending with a letter or digit. It can't start with `goog` or contain `google`.

  - `project_number: string`

    Project number, not project ID, of the Google Cloud project that holds the bucket.

  - `region: string`

    The bucket's Google Cloud region, such as `us-east5`: one of the single regions that the setup guide lists. Dual-regions and multi-regions aren't supported.
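
The rules above can be checked locally before a request is sent. A minimal sketch: the helper `gcp_config` is hypothetical, and the digits-only test for `project_number` is an assumption used to catch a project ID passed by mistake. The region is passed through unchecked because the supported list is in the setup guide.

```python
import re

# 3 to 63 characters: first and last are a lowercase letter or digit,
# and the 1 to 61 in between may also be hyphens.
BUCKET_NAME = re.compile(r"[a-z0-9][a-z0-9-]{1,61}[a-z0-9]")


def gcp_config(bucket_name: str, project_number: str, region: str) -> dict:
    """Hypothetical helper: validate inputs and build the config object."""
    if not BUCKET_NAME.fullmatch(bucket_name):
        raise ValueError("bucket_name has an invalid length or characters")
    if bucket_name.startswith("goog") or "google" in bucket_name:
        raise ValueError("bucket_name can't start with goog or contain google")
    # Assumption: a project number consists only of ASCII digits.
    if not (project_number.isascii() and project_number.isdigit()):
        raise ValueError("pass the project number, not the project ID")
    return {
        "type": "gcp",
        "bucket_name": bucket_name,
        "project_number": project_number,
        "region": region,
    }
```

A name that still has its `gs://` prefix fails the pattern, because `:` and `/` aren't allowed characters.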

### Beta Grant Required Error Details

- `BetaGrantRequiredErrorDetails object`

  - `error_code: "grant_required"`

### Beta Invalid Storage ARN Error Details

- `BetaInvalidStorageARNErrorDetails object`

  - `error_code: "invalid_storage_arn"`

### Beta Pending Configuration External Storage Status

- `BetaPendingConfigurationExternalStorageStatus object`

  The storage isn't verified yet.

  - `type: "pending_configuration"`

    default: pending_configuration

### Beta Provider Not Allowed Error Details

- `BetaProviderNotAllowedErrorDetails object`

  - `error_code: "provider_not_allowed"`

### Beta Storage Already Registered Error Details

- `BetaStorageAlreadyRegisteredErrorDetails object`

  - `error_code: "storage_already_registered"`

### Beta Storage Attach Limit Reached Error Details

- `BetaStorageAttachLimitReachedErrorDetails object`

  - `error_code: "storage_attach_limit_reached"`

### Beta Storage Capacity Reached Error Details

- `BetaStorageCapacityReachedErrorDetails object`

  - `error_code: "storage_capacity_reached"`

  - `field: string`

    The request field at fault.

### Beta Storage Changed Concurrently Error Details

- `BetaStorageChangedConcurrentlyErrorDetails object`

  - `error_code: "storage_changed_concurrently"`

  - `field: string`

    The storage setting that changed.

### Beta Storage Not Attachable Error Details

- `BetaStorageNotAttachableErrorDetails object`

  - `error_code: "storage_not_attachable"`

  - `field: string`

    The request field at fault.

### Beta Storage Profile Still Required Error Details

- `BetaStorageProfileStillRequiredErrorDetails object`

  - `error_code: "storage_profile_still_required"`

### Beta Storage Verification Failed Error Details

- `BetaStorageVerificationFailedErrorDetails object`

  - `error_code: "storage_verification_failed"`

  - `failed_checks: array of BetaExternalStorageFailedCheck`

    One entry for each check that failed.

    - `check: "already_registered" or "assume_role" or "bucket_empty" or 33 more`

      Name of the check that failed, such as `versioning`, for code to branch on. New names may be added; `other` stands for a check this API does not name. The value is only a name and carries no data of its own.

      - `"already_registered"`

      - `"assume_role"`

      - `"bucket_empty"`

      - `"bucket_not_confirmed"`

      - `"bucket_policy"`

      - `"bucket_settings"`

      - `"default_encryption"`

      - `"deletion_policy"`

      - `"encryption"`

      - `"grant_mismatch"`

      - `"key_usable"`

      - `"kms_key_refused"`

      - `"lifecycle_no_archive"`

      - `"lifecycle_rules"`

      - `"lifecycle_template"`

      - `"location_mismatch"`

      - `"object_lock"`

      - `"other"`

      - `"ownership_enforced"`

      - `"probe_failed"`

      - `"probe_object"`

      - `"probe_storage_class"`

      - `"public_access_block"`

      - `"region"`

      - `"replication"`

      - `"request_metrics"`

      - `"request_payment"`

      - `"transcripts_support"`

      - `"trust_ingest_role"`

      - `"trust_maintenance_role"`

      - `"trust_media_erasure_role"`

      - `"trust_read_role"`

      - `"trust_transcripts_role"`

      - `"trust_transcripts_verify_role"`

      - `"trust_verify_role"`

      - `"versioning"`

    - `message: string`

      What failed and how to fix it, in plain words.

    - `role: "ingest" or "maintenance" or "media_erasure" or 4 more or null`

      The part of your access grant that the check is about, such as `ingest`: on AWS, one of the IAM roles your setup created; on Google Cloud, the grant to one of Anthropic's service accounts. `null` when the check is not about a specific role or grant. New names may be added. The value is only a name and carries no data of its own.

      - `"ingest"`

      - `"maintenance"`

      - `"media_erasure"`

      - `"read"`

      - `"transcripts"`

      - `"transcripts_verify"`

      - `"verify"`

  - `field: optional string or null`

    The request field at fault. Sent when the refused request creates or updates a Workspace.

### Beta Unsupported Region Error Details

- `BetaUnsupportedRegionErrorDetails object`

  - `error_code: "unsupported_region"`

## Errors

### external_storage_in_use

HTTP status 400

- `error_code: "external_storage_in_use"`

  The External Storage is `active` or `draining`, so this delete didn't erase it. The error's `message` says what to do next. On `draining` storage, this delete may have started a removal that can't be undone: get the storage and read `status.removal_started` to find out.

  - `details: BetaExternalStorageInUseErrorDetails`

    - `error_code: "external_storage_in_use"`
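
After this error, a fresh read of the storage shows whether the refused delete started a removal. A minimal sketch, assuming `status` is the parsed `status` object from that read and that `draining` appears as its `type`; the helper name and the returned labels are hypothetical.

```python
def next_step_after_in_use(status: dict) -> str:
    """Hypothetical helper: pick a follow-up from a freshly read status."""
    # Assumption: the state name, such as "draining", is in status["type"].
    if status["type"] == "draining" and status.get("removal_started", False):
        # The removal can't be undone; another delete finishes it.
        return "delete_again"
    # Otherwise, defer to the instructions in the error's message.
    return "follow_error_message"
```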

### external_storage_in_workspace_policy

HTTP status 400

- `error_code: "external_storage_in_workspace_policy"`

  The External Storage can't be deleted while an Enterprise Frontier Safeguards workspace policy lists it as allowed storage.

  - `details: BetaExternalStorageInWorkspacePolicyErrorDetails`

    - `error_code: "external_storage_in_workspace_policy"`

### external_storage_not_available

HTTP status 400

- `error_code: "external_storage_not_available"`

  External Storage isn't available for this Workspace, so only `internal` storage is accepted. The error's `message` says why.

  - `details: BetaExternalStorageNotAvailableErrorDetails`

    - `error_code: "external_storage_not_available"`

### grant_required

HTTP status 400

- `error_code: "grant_required"`

  Anthropic has not approved External Storage for the organization, for the Workspace, or (when the storage is bound to a user profile) for that user profile. Contact your Anthropic account team.

  - `details: BetaGrantRequiredErrorDetails`

    - `error_code: "grant_required"`

### invalid_storage_arn

HTTP status 400

- `error_code: "invalid_storage_arn"`

  On Claude Platform on AWS, the External Storage ID in the request is neither a bucket ARN nor an `estrg_` ID, or it is the `estrg_` ID of AWS storage. Refer to AWS storage by its bucket ARN, `arn:<partition>:s3:::<bucket_name>`, which responses return as the storage's `id`.

  - `details: BetaInvalidStorageARNErrorDetails`

    - `error_code: "invalid_storage_arn"`
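
The two accepted ID shapes can be told apart before sending a request. A minimal sketch: both helper names are hypothetical, and the pattern only checks the outline of the ARN.

```python
import re

# Outline of arn:<partition>:s3:::<bucket_name>, with no object key.
BUCKET_ARN = re.compile(r"arn:[^:]+:s3:::[^:/]+")


def bucket_arn(bucket_name: str, partition: str) -> str:
    """Hypothetical helper: build the ID used for AWS storage on Claude Platform on AWS."""
    # partition is the partition of the bucket's region.
    return f"arn:{partition}:s3:::{bucket_name}"


def id_shape(storage_id: str) -> str:
    """Hypothetical helper: classify an ID as "arn", "estrg" or "invalid"."""
    if BUCKET_ARN.fullmatch(storage_id):
        return "arn"
    if storage_id.startswith("estrg_"):
        return "estrg"
    return "invalid"
```

An `"estrg"` result isn't enough on its own: on Claude Platform on AWS, the request is still refused if that ID belongs to AWS storage. Reusing the `id` from an earlier response avoids building the ARN by hand.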

### provider_not_allowed

HTTP status 400

- `error_code: "provider_not_allowed"`

  The request can't use External Storage on this cloud provider. The error's `message` says why.

  - `details: BetaProviderNotAllowedErrorDetails`

    - `error_code: "provider_not_allowed"`

### storage_attach_limit_reached

HTTP status 400

- `error_code: "storage_attach_limit_reached"`

  The Workspace has reached its limit of 100 different External Storage resources attached over its lifetime. Detached storage counts toward the limit until it is deleted.

  - `details: BetaStorageAttachLimitReachedErrorDetails`

    - `error_code: "storage_attach_limit_reached"`
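
The limit counts distinct storage resources, not current attachments. A minimal sketch of that arithmetic, assuming the caller keeps its own records of attached and deleted IDs; the helper name is hypothetical.

```python
ATTACH_LIMIT = 100


def attach_slots_left(ever_attached: list, deleted: list) -> int:
    """Hypothetical helper: estimate how many new resources can be attached."""
    # Sets count each resource once, however often it was attached.
    # Detached storage stays in the count; only deleted storage leaves it.
    counted = set(ever_attached) - set(deleted)
    return max(ATTACH_LIMIT - len(counted), 0)
```

Under this reading, detaching storage frees nothing, while deleting detached storage frees one slot per resource.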

### storage_capacity_reached

HTTP status 400

- `error_code: "storage_capacity_reached"`

  Anthropic has no capacity for this External Storage at the moment. Contact your Anthropic account team.

  - `details: BetaStorageCapacityReachedErrorDetails`

    - `error_code: "storage_capacity_reached"`

    - `field: string`

      The request field at fault.

### storage_not_attachable

HTTP status 400

- `error_code: "storage_not_attachable"`

  This External Storage can't be attached to the setting named in `field`. The error's `message` says why.

  - `details: BetaStorageNotAttachableErrorDetails`

    - `error_code: "storage_not_attachable"`

    - `field: string`

      The request field at fault.

### storage_profile_still_required

HTTP status 400

- `error_code: "storage_profile_still_required"`

  This storage is bound to a different user profile than storage the Workspace has attached, or than `active` or `draining` storage the Workspace once had for safeguards data. If the Workspace uses the conflicting storage only for transcripts, detaching it clears this error. Detaching safeguards storage doesn't clear it, so use a new Workspace instead.

  - `details: BetaStorageProfileStillRequiredErrorDetails`

    - `error_code: "storage_profile_still_required"`
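
The choice between detaching storage and using a new Workspace can be sketched as follows. The `WorkspaceStorage` record, its `attached` and `held_safeguards_data` fields, and the returned labels are hypothetical client-side bookkeeping, not API fields.

```python
from dataclasses import dataclass
from typing import List


@dataclass
class WorkspaceStorage:
    """Hypothetical record of storage the Workspace has or once had."""
    user_profile_id: str
    status: str  # such as "active" or "draining"
    attached: bool
    held_safeguards_data: bool


def resolve_profile_conflict(
    new_profile_id: str, history: List[WorkspaceStorage]
) -> str:
    others = [s for s in history if s.user_profile_id != new_profile_id]
    # Safeguards storage conflicts while attached, and after detaching
    # for as long as it is active or draining.
    if any(
        s.held_safeguards_data
        and (s.attached or s.status in ("active", "draining"))
        for s in others
    ):
        return "use_new_workspace"
    # Any attached storage left at this point held no safeguards data.
    if any(s.attached for s in others):
        return "detach_transcripts_storage"
    return "no_conflict"
```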

### storage_verification_failed

HTTP status 400

- `error_code: "storage_verification_failed"`

  The External Storage failed verification, so the request changed nothing. `failed_checks` lists what to fix.

  - `details: BetaStorageVerificationFailedErrorDetails`

    - `error_code: "storage_verification_failed"`

    - `failed_checks: array of BetaExternalStorageFailedCheck`

      One entry for each check that failed.

      - `check: "already_registered" or "assume_role" or "bucket_empty" or 33 more`

        Name of the check that failed, such as `versioning`, for code to branch on. New names may be added; `other` stands for a check this API does not name. The value is only a name and carries no data of its own.

        - `"already_registered"`

        - `"assume_role"`

        - `"bucket_empty"`

        - `"bucket_not_confirmed"`

        - `"bucket_policy"`

        - `"bucket_settings"`

        - `"default_encryption"`

        - `"deletion_policy"`

        - `"encryption"`

        - `"grant_mismatch"`

        - `"key_usable"`

        - `"kms_key_refused"`

        - `"lifecycle_no_archive"`

        - `"lifecycle_rules"`

        - `"lifecycle_template"`

        - `"location_mismatch"`

        - `"object_lock"`

        - `"other"`

        - `"ownership_enforced"`

        - `"probe_failed"`

        - `"probe_object"`

        - `"probe_storage_class"`

        - `"public_access_block"`

        - `"region"`

        - `"replication"`

        - `"request_metrics"`

        - `"request_payment"`

        - `"transcripts_support"`

        - `"trust_ingest_role"`

        - `"trust_maintenance_role"`

        - `"trust_media_erasure_role"`

        - `"trust_read_role"`

        - `"trust_transcripts_role"`

        - `"trust_transcripts_verify_role"`

        - `"trust_verify_role"`

        - `"versioning"`

      - `message: string`

        What failed and how to fix it, in plain words.

      - `role: "ingest" or "maintenance" or "media_erasure" or 4 more or null`

        The part of your access grant that the check is about, such as `ingest`: on AWS, one of the IAM roles your setup created; on Google Cloud, the grant to one of Anthropic's service accounts. `null` when the check is not about a specific role or grant. New names may be added. The value is only a name and carries no data of its own.

        - `"ingest"`

        - `"maintenance"`

        - `"media_erasure"`

        - `"read"`

        - `"transcripts"`

        - `"transcripts_verify"`

        - `"verify"`

    - `field: optional string or null`

      The request field at fault. Sent when the refused request creates or updates a Workspace.
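
One error can list several failed checks, so grouping them by `role` may help when each role or grant is fixed in a different place. A minimal sketch, assuming `details` is the parsed object shown above; the helper name and the shape of its result are hypothetical.

```python
def summarize_verification_failure(details: dict) -> dict:
    """Hypothetical helper: group failure messages by role."""
    by_role = {}
    for failed in details["failed_checks"]:
        # The None key collects checks that aren't about a role or grant.
        by_role.setdefault(failed["role"], []).append(failed["message"])
    return {
        # field is optional and nullable, so get() covers both cases.
        "field": details.get("field"),
        "messages_by_role": by_role,
    }
```

Since the refused request changed nothing, it can be sent again after the listed problems are fixed.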

### unsupported_region

HTTP status 400

- `error_code: "unsupported_region"`

  `provider_config.region` is not a region where External Storage is available.

  - `details: BetaUnsupportedRegionErrorDetails`

    - `error_code: "unsupported_region"`

### storage_already_registered

HTTP status 409

- `error_code: "storage_already_registered"`

  The organization already has an External Storage for this bucket and has not deleted it. List the organization's External Storage to find it.

  - `details: BetaStorageAlreadyRegisteredErrorDetails`

    - `error_code: "storage_already_registered"`
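
The error details don't include the existing storage's ID, so a client has to look it up in the list results. A minimal sketch, assuming each listed item carries a `provider_config` object with `type` and `bucket_name`, and that the caller has already fetched every page; the helper name is hypothetical.

```python
from typing import Iterable, Optional


def find_registered(
    storages: Iterable[dict], provider: str, bucket_name: str
) -> Optional[dict]:
    """Hypothetical helper: return the first storage for this bucket, or None."""
    for storage in storages:
        # Assumption: listed items include provider_config.
        config = storage["provider_config"]
        # Match the provider too, in case a name exists on more than one cloud.
        if config["type"] == provider and config.get("bucket_name") == bucket_name:
            return storage
    return None
```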

### storage_changed_concurrently

HTTP status 409

- `error_code: "storage_changed_concurrently"`

  Another request changed this storage setting while this one was running, so this request left the setting unchanged. Read the Workspace again, and resend the request if you still want the change.

  - `details: BetaStorageChangedConcurrentlyErrorDetails`

    - `error_code: "storage_changed_concurrently"`

    - `field: string`

      The storage setting that changed.
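
The read-then-resend advice can be sketched as a bounded retry loop. The exception class and the three callables are hypothetical stand-ins for your own HTTP code, and the limit of three attempts is an arbitrary assumption.

```python
from typing import Callable, Optional


class StorageChangedConcurrently(Exception):
    """Hypothetical exception for error_code storage_changed_concurrently."""

    def __init__(self, field: str):
        super().__init__(field)
        self.field = field  # the storage setting that changed


def update_with_reread(
    send_update: Callable[[], dict],
    read_workspace: Callable[[], dict],
    still_wanted: Callable[[dict, str], bool],
    max_attempts: int = 3,  # assumption: an arbitrary cap
) -> Optional[dict]:
    """Return the update's result, or None if the change is no longer wanted."""
    for attempt in range(1, max_attempts + 1):
        try:
            return send_update()
        except StorageChangedConcurrently as err:
            if attempt == max_attempts:
                raise  # out of attempts: surface the conflict
            # Re-read first so the other request's change isn't overwritten blindly.
            if not still_wanted(read_workspace(), err.field):
                return None
    return None  # reached only when max_attempts is less than 1
```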