---
title: Federation
url: https://platform.claude.com/docs/en/api/beta/organization/federation
---

# Federation

## Federation › Issuers

### Create Federation Issuer

**POST** `/v1/organizations/federation_issuers`

**Requires an OAuth access token with the `org:admin` scope**, from `ant auth login --scope org:admin` or a workload identity federation rule; Admin API keys are not accepted. See [Manage WIF with the Admin API](https://platform.claude.com/docs/en/manage-claude/wif-admin-api?sdk=http).

Register an OIDC issuer that Anthropic will trust for workload identity
federation in your organization.

The `jwks` field controls how the issuer's signing keys are obtained and
takes one of three shapes selected by `type`: `discovery` (resolve keys
through OIDC discovery), `explicit_url` (fetch keys from a fixed JWKS
URL), or `inline` (provide a static key set). When `jwks.type` is
`discovery` and no `discovery_base` is set, the issuer URL must be
publicly reachable over HTTPS so Anthropic can fetch the discovery
document; for `explicit_url` and `inline` modes the issuer URL is only
matched as the JWT's `iss` claim and is not fetched.
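
A minimal sketch of the three `jwks` shapes and how one fits into a create request. The helpers `jwks_json` and `create_issuer`, the `ANTHROPIC_OAUTH_TOKEN` variable (an `org:admin` OAuth access token), and the `example.com` URLs are hypothetical; the JSON field names come from the body parameters on this page.

```bash
# Hypothetical helper: print a jwks object for the mode named in $1.
# $2 is inserted verbatim, so it must already be JSON-safe.
jwks_json() {
  case "$1" in
    discovery)    printf '{"type":"discovery"}' ;;
    explicit_url) printf '{"type":"explicit_url","url":"%s"}' "$2" ;;
    inline)       printf '{"type":"inline","keys":[%s]}' "$2" ;;  # $2: JWK object(s)
    *)            echo "unknown jwks type: $1" >&2; return 1 ;;
  esac
}

# Hypothetical helper: create_issuer NAME ISSUER_URL JWKS_JSON
# Assumption: ANTHROPIC_OAUTH_TOKEN holds an org:admin OAuth access token.
create_issuer() {
  curl https://api.anthropic.com/v1/organizations/federation_issuers \
    -H 'Content-Type: application/json' \
    -H 'anthropic-version: 2026-10-21' \
    -H "Authorization: Bearer $ANTHROPIC_OAUTH_TOKEN" \
    -d "$(printf '{"name":"%s","issuer_url":"%s","jwks":%s}' "$1" "$2" "$3")"
}

# Usage (hypothetical URLs):
# create_issuer internal-idp https://idp.example.com \
#   "$(jwks_json explicit_url https://keys.example.com/jwks.json)"
```

Because the issuer URL is never fetched in `explicit_url` or `inline` mode, those modes can suit an issuer whose own URL is not publicly reachable.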

#### Headers

- `"anthropic-version": optional string`

  The version of the Claude API you want to use.

  See [versioning and version history](https://platform.claude.com/docs/en/api/versioning?sdk=http) for details.

- `"anthropic-beta": optional array of AnthropicBeta`

  Optional header to specify the beta version(s) you want to use.

  - `string`

  - `"computer-use-2024-10-22"`

  - `"computer-use-2025-01-24"`

  - `"output-128k-2025-02-19"`

  - `"mcp-client-2025-04-04"`

  - `"mcp-client-2025-11-20"`

  - `"dev-full-thinking-2025-05-14"`

  - `"interleaved-thinking-2025-05-14"`

  - `"code-execution-2025-05-22"`

  - `"context-1m-2025-08-07"`

  - `"context-management-2025-06-27"`

  - `"model-context-window-exceeded-2025-08-26"`

  - `"fast-mode-2026-02-01"`

  - `"output-300k-2026-03-24"`

  - `"user-profiles-2026-03-24"`

  - `"user-profiles-2026-08-18"`

  - `"user-profiles-2026-09-04"`

  - `"advisor-tool-2026-03-01"`

  - `"managed-agents-2026-04-01"`

  - `"dreaming-2026-04-21"`

  - `"thinking-token-count-2026-05-13"`

  - `"server-side-fallback-2026-06-01"`

  - `"server-side-fallback-2026-07-01"`

  - `"fallback-credit-2026-06-01"`

  - `"fallback-credit-2026-07-01"`

  - `"agent-memory-2026-07-22"`

  - `"mid-conversation-tool-changes-2026-07-01"`

  - `"compact-2026-01-12"`

  - `"computer-use-2025-11-24"`

  - `"mcp-tunnels-2026-06-22"`

  - `"structured-outputs-2025-11-13"`

  - `"task-budgets-2026-03-13"`

  - `"thinking-display-updates-2026-08-18"`

  - `"mid-conversation-output-config-2026-07-01"`

  - `"thinking-binding-controls-2026-08-01"`

  - `"mid-conversation-system-clear-at-2026-08-21"`

  - `"compact-2026-09-04"`

  - `"inline-tools-2026-09-15"`

  - `"mcp-client-2026-09-15"`

  - `"ce-plugins-2026-09-01"`

  - `"spend-limit-reads-2026-09-26"`

  - `"telemetry-destinations-2026-08-11"`

  - `"webhooks-2026-10-07"`

  - `"admin-user-sign-out-2026-10-08"`

  - `"message-threads-2026-08-12"`

  - `"analytics-usage-cost-2026-08-24"`

  - `"experimental-claude-tag-2026-10-21"`

  - `"admin-ip-allowlist-2026-10-22"`

  - `"ce-claude-code-managed-settings-2026-10-06"`

  - `"ce-connectors-2026-09-16"`

  - `"ce-project-tags-2026-10-09"`

  - `"efs-2026-10-01"`

  - `"google-managed-data-controls-2026-09-01"`

  - `"mcp-client-2026-11-21"`

  - `"platform-efs-attestation-2026-11-05"`

  - `"resumption-2026-10-08"`

  - `"thinking-display-titles-2026-12-01"`

  - `"user-profiles-billing-2026-10-01"`

#### Body parameters

- `issuer_url: string`

  The value that the `iss` claim of incoming JWTs must match exactly.

  minLength: 1

- `name: string`

  Slug identifier (lowercase, digits, hyphens). Unique within the organization; a duplicate name returns 409.

  minLength: 1, maxLength: 255

- `check_jti: optional boolean or null`

  Whether the jwt-bearer exchange enforces single use of each `jti` (replay protection) for tokens from this issuer. Defaults to `true`. Applies only to assertions that carry a `jti` claim; tokens without one are accepted without single-use enforcement.

- `jwks: optional BetaJWKSDiscovery or BetaJWKSExplicitURL or BetaJWKSInline`

  How signing keys are obtained. Defaults to OIDC discovery.

  - `BetaJWKSDiscovery object`

    JWKS via the issuer's OIDC discovery document.

    - `type: "discovery"`

    - `ca_cert_pem: optional string or null`

      Optional custom CA (PEM) for TLS verification of the JWKS fetch.

      maxLength: 8192

    - `discovery_base: optional string or null`

      Set when the discovery URL differs from `issuer_url`.

  - `BetaJWKSExplicitURL object`

    JWKS fetched from a fixed endpoint.

    - `type: "explicit_url"`

    - `url: string`

      JWKS endpoint.

      minLength: 1

    - `ca_cert_pem: optional string or null`

      Optional custom CA (PEM) for TLS verification of the JWKS fetch.

      maxLength: 8192

  - `BetaJWKSInline object`

    JWKS supplied directly; no network fetch.

    - `type: "inline"`

    - `keys: array of map[unknown]`

      Inline JWK objects.

      minItems: 1

- `max_jwt_lifetime_seconds: optional number or null`

  Maximum allowed iat→exp spread for assertions from this issuer (1-176400 seconds, i.e. up to 49h). Defaults to 3600 (1h). Assertions must carry both `iat` and `exp`; a missing `iat` is rejected.

  minimum: 1, maximum: 176400
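
The effect of `max_jwt_lifetime_seconds` and `check_jti` can be modeled locally. This is a rough sketch of the rules as described above, not Anthropic's implementation: the function `accept_assertion`, its variables, and the in-memory `jti` list are hypothetical, it skips signature and expiry checks, and it assumes a lifetime exactly equal to the maximum is allowed.

```bash
MAX_JWT_LIFETIME_SECONDS=3600  # documented default
CHECK_JTI=true                 # documented default
SEEN_JTI=" "                   # hypothetical space-delimited replay cache

# Hypothetical helper: accept_assertion IAT EXP [JTI]
accept_assertion() {
  if [ -z "$1" ] || [ -z "$2" ]; then
    echo "reject: missing iat or exp"; return 1
  fi
  # Assumption: a lifetime equal to the maximum passes.
  if [ $(( $2 - $1 )) -gt "$MAX_JWT_LIFETIME_SECONDS" ]; then
    echo "reject: lifetime too long"; return 1
  fi
  # Single-use enforcement applies only when a jti is present.
  jti="${3:-}"
  if [ "$CHECK_JTI" = true ] && [ -n "$jti" ]; then
    case "$SEEN_JTI" in
      *" $jti "*) echo "reject: jti reused"; return 1 ;;
    esac
    SEEN_JTI="$SEEN_JTI$jti "
  fi
  echo "accept"
}

accept_assertion 1700000000 1700003600 job-1          # accept
accept_assertion 1700000000 1700003600 job-1 || true  # reject: jti reused
```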

#### Returns

- `BetaFederationIssuer object`

  Registered external OIDC identity provider.

  Records an external IdP the organization trusts for the RFC 7523
  jwt-bearer grant. The `issuer_url` must match the JWT `iss` claim exactly.

  - `type: "federation_issuer"`

    default: federation_issuer

  - `id: string`

    Tagged ID of the federation issuer.

  - `archived_at: string or null`

    If set, all rules referencing this issuer reject token exchange.

    format: date-time

  - `archived_by_actor_id: string or null`

    Tagged ID (`user_`/`svac_`) of the actor that archived this issuer.

  - `check_jti: boolean`

    Whether the jwt-bearer exchange enforces single use of each `jti` (replay protection) for tokens from this issuer. Applies only to assertions that carry a `jti` claim; tokens without one are accepted without single-use enforcement.

  - `created_at: string`

    When this issuer was created.

    format: date-time

  - `created_by_actor_id: string or null`

    Tagged ID (`user_`/`svac_`) of the actor that created this issuer.

  - `issuer_url: string`

    The `iss` claim value. Incoming JWTs must match exactly.

  - `jwks: BetaJWKSDiscovery or BetaJWKSExplicitURL or BetaJWKSInline`

    How signing keys are obtained for signature verification.

    - `BetaJWKSDiscovery object`

      JWKS via the issuer's OIDC discovery document.

      - `type: "discovery"`

      - `ca_cert_pem: optional string or null`

        Optional custom CA (PEM) for TLS verification of the JWKS fetch.

        maxLength: 8192

      - `discovery_base: optional string or null`

        Set when the discovery URL differs from `issuer_url`.

    - `BetaJWKSExplicitURL object`

      JWKS fetched from a fixed endpoint.

      - `type: "explicit_url"`

      - `url: string`

        JWKS endpoint.

        minLength: 1

      - `ca_cert_pem: optional string or null`

        Optional custom CA (PEM) for TLS verification of the JWKS fetch.

        maxLength: 8192

    - `BetaJWKSInline object`

      JWKS supplied directly; no network fetch.

      - `type: "inline"`

      - `keys: array of map[unknown]`

        Inline JWK objects.

        minItems: 1

  - `jwks_polling_disabled_at: string or null`

    If set, Anthropic's JWKS poller has paused polling for this issuer after repeated fetch failures. Once the upstream JWKS endpoint is fixed, re-enable polling by sending `jwks_polling_disabled: false` to the Update Federation Issuer endpoint. You may need a Console session for this if the issuer backs a rule with any scope other than `workspace:developer` or `workspace:inference`. See [Permissions and constraints](https://platform.claude.com/docs/en/manage-claude/wif-admin-api?sdk=http#permissions-and-constraints).

    format: date-time

  - `max_jwt_lifetime_seconds: number`

    Maximum allowed iat→exp spread for assertions from this issuer (1-176400 seconds, i.e. up to 49h). Assertions must carry both `iat` and `exp`; a missing `iat` is rejected.

  - `name: string`

    Admin-chosen slug identifier.

  - `poll_status: BetaFederationIssuerPollStatus or null`

    Live state of Anthropic's JWKS polling for this issuer. Populated in both single-issuer and list responses, including for archived issuers. Typically null for inline-key issuers (which are not polled), when poll status is temporarily unavailable, or before polling has started.

    - `consecutive_failures: number`

      Consecutive fetch failures since the last success.

    - `last_fetched_at: string or null`

      When the last successful fetch completed.

      format: date-time

    - `next_poll_at: string or null`

      When the next fetch is scheduled. Null if paused.

      format: date-time

  - `updated_at: string`

    When this issuer was last updated.

    format: date-time

  - `updated_by_actor_id: string or null`

    Tagged ID (`user_`/`svac_`) of the actor that last updated this issuer.
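
Since `issuer_url` must equal the `iss` claim exactly, it may help to compare a sample token against the registered value before relying on it. A minimal sketch, assuming the hypothetical helpers `jwt_iss` and `iss_matches`, a `base64` that accepts `-d`, and a single-line JSON payload without escaped characters. It only decodes the token and does not verify its signature.

```bash
# Hypothetical helper: print the iss claim of a compact JWT (no verification).
jwt_iss() {
  # Take the payload segment and map base64url to standard base64.
  payload=$(printf '%s' "$1" | cut -d. -f2 | tr '_-' '/+')
  # JWT segments omit padding, so restore it before decoding.
  case $(( ${#payload} % 4 )) in
    2) payload="${payload}==" ;;
    3) payload="${payload}=" ;;
  esac
  # Assumption: a simple pattern match is enough; prefer a JSON parser in practice.
  printf '%s' "$payload" | base64 -d |
    sed -n 's/.*"iss"[[:space:]]*:[[:space:]]*"\([^"]*\)".*/\1/p'
}

# Hypothetical helper: iss_matches TOKEN ISSUER_URL (exact string comparison).
iss_matches() {
  [ "$(jwt_iss "$1")" = "$2" ]
}

# Usage:
# iss_matches "$TOKEN" https://token.actions.githubusercontent.com && echo match
```

Under an exact comparison, a difference as small as a trailing slash counts as a mismatch.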

#### Errors

Any method can also return the general [HTTP errors](https://platform.claude.com/docs/en/api/errors?sdk=http).

Each code below is the value of `error.details.error_code` in the response body.

- `sandbox_egress_restricted` (HTTP status 403)

  The request came from a Claude sandbox with restricted network access, and such sandboxes cannot call this endpoint. Send the request from outside the sandbox or from a sandbox with unrestricted network access.
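
One way a script might branch on the HTTP status and `error.details.error_code` is sketched here. The helpers `error_code` and `explain_failure` are hypothetical, the sample body is abbreviated to the documented path, and the pattern match assumes `error_code` appears once in the response.

```bash
# Hypothetical helper: print error.details.error_code from a JSON body, if any.
error_code() {
  printf '%s' "$1" | tr -d '\n' |
    sed -n 's/.*"error_code"[[:space:]]*:[[:space:]]*"\([^"]*\)".*/\1/p'
}

# Hypothetical helper: explain_failure HTTP_STATUS BODY
explain_failure() {
  case "$1:$(error_code "$2")" in
    403:sandbox_egress_restricted) echo "retry from outside the restricted sandbox" ;;
    409:*)                         echo "issuer name is probably already in use" ;;
    *)                             echo "HTTP $1: see the general HTTP errors" ;;
  esac
}

# Abbreviated sample body (assumption: real responses carry more fields).
explain_failure 403 '{"error":{"details":{"error_code":"sandbox_egress_restricted"}}}'
```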

#### Example

```bash
curl https://api.anthropic.com/v1/organizations/federation_issuers \
    -H 'Content-Type: application/json' \
    -H 'anthropic-version: 2026-10-21' \
    -H "Authorization: Bearer $ANTHROPIC_API_KEY" \
    -d '{
          "issuer_url": "https://token.actions.githubusercontent.com",
          "name": "github-actions"
        }'
```

##### Response (200)

```json
{
  "id": "fdis_01SDCCSbTxrXDpWc1phhtcfK",
  "archived_at": "2019-12-27T18:11:19.117Z",
  "archived_by_actor_id": "archived_by_actor_id",
  "check_jti": true,
  "created_at": "2024-10-30T23:58:27.427722Z",
  "created_by_actor_id": "created_by_actor_id",
  "issuer_url": "https://token.actions.githubusercontent.com",
  "jwks": {
    "type": "discovery",
    "ca_cert_pem": "ca_cert_pem",
    "discovery_base": "discovery_base"
  },
  "jwks_polling_disabled_at": "2019-12-27T18:11:19.117Z",
  "max_jwt_lifetime_seconds": 0,
  "name": "github-actions",
  "poll_status": {
    "consecutive_failures": 0,
    "last_fetched_at": "2019-12-27T18:11:19.117Z",
    "next_poll_at": "2019-12-27T18:11:19.117Z"
  },
  "type": "federation_issuer",
  "updated_at": "2024-10-30T23:58:27.427722Z",
  "updated_by_actor_id": "updated_by_actor_id"
}
```

### List Federation Issuers

**GET** `/v1/organizations/federation_issuers`

**Requires an OAuth access token with the `org:admin` scope**, from `ant auth login --scope org:admin` or a workload identity federation rule; Admin API keys are not accepted. See [Manage WIF with the Admin API](https://platform.claude.com/docs/en/manage-claude/wif-admin-api?sdk=http).

List federation issuers in your organization.

Archived issuers are excluded unless `include_archived=true`.

#### Query parameters

- `include_archived: optional boolean`

  Include archived resources. Defaults to false.

  default: false

- `limit: optional number`

  Number of results per page.

  default: 20, minimum: 1, maximum: 100

- `page: optional string`

  Opaque cursor from a previous response's `next_page`.

#### Headers

- `"anthropic-version": optional string`

  The version of the Claude API you want to use.

  See [versioning and version history](https://platform.claude.com/docs/en/api/versioning?sdk=http) for details.

- `"anthropic-beta": optional array of AnthropicBeta`

  Optional header to specify the beta version(s) you want to use.

  - `string`

  - `"computer-use-2024-10-22"`

  - `"computer-use-2025-01-24"`

  - `"output-128k-2025-02-19"`

  - `"mcp-client-2025-04-04"`

  - `"mcp-client-2025-11-20"`

  - `"dev-full-thinking-2025-05-14"`

  - `"interleaved-thinking-2025-05-14"`

  - `"code-execution-2025-05-22"`

  - `"context-1m-2025-08-07"`

  - `"context-management-2025-06-27"`

  - `"model-context-window-exceeded-2025-08-26"`

  - `"fast-mode-2026-02-01"`

  - `"output-300k-2026-03-24"`

  - `"user-profiles-2026-03-24"`

  - `"user-profiles-2026-08-18"`

  - `"user-profiles-2026-09-04"`

  - `"advisor-tool-2026-03-01"`

  - `"managed-agents-2026-04-01"`

  - `"dreaming-2026-04-21"`

  - `"thinking-token-count-2026-05-13"`

  - `"server-side-fallback-2026-06-01"`

  - `"server-side-fallback-2026-07-01"`

  - `"fallback-credit-2026-06-01"`

  - `"fallback-credit-2026-07-01"`

  - `"agent-memory-2026-07-22"`

  - `"mid-conversation-tool-changes-2026-07-01"`

  - `"compact-2026-01-12"`

  - `"computer-use-2025-11-24"`

  - `"mcp-tunnels-2026-06-22"`

  - `"structured-outputs-2025-11-13"`

  - `"task-budgets-2026-03-13"`

  - `"thinking-display-updates-2026-08-18"`

  - `"mid-conversation-output-config-2026-07-01"`

  - `"thinking-binding-controls-2026-08-01"`

  - `"mid-conversation-system-clear-at-2026-08-21"`

  - `"compact-2026-09-04"`

  - `"inline-tools-2026-09-15"`

  - `"mcp-client-2026-09-15"`

  - `"ce-plugins-2026-09-01"`

  - `"spend-limit-reads-2026-09-26"`

  - `"telemetry-destinations-2026-08-11"`

  - `"webhooks-2026-10-07"`

  - `"admin-user-sign-out-2026-10-08"`

  - `"message-threads-2026-08-12"`

  - `"analytics-usage-cost-2026-08-24"`

  - `"experimental-claude-tag-2026-10-21"`

  - `"admin-ip-allowlist-2026-10-22"`

  - `"ce-claude-code-managed-settings-2026-10-06"`

  - `"ce-connectors-2026-09-16"`

  - `"ce-project-tags-2026-10-09"`

  - `"efs-2026-10-01"`

  - `"google-managed-data-controls-2026-09-01"`

  - `"mcp-client-2026-11-21"`

  - `"platform-efs-attestation-2026-11-05"`

  - `"resumption-2026-10-08"`

  - `"thinking-display-titles-2026-12-01"`

  - `"user-profiles-billing-2026-10-01"`

#### Returns

- `data: array of BetaFederationIssuer`

  - `type: "federation_issuer"`

    default: federation_issuer

  - `id: string`

    Tagged ID of the federation issuer.

  - `archived_at: string or null`

    If set, all rules referencing this issuer reject token exchange.

    format: date-time

  - `archived_by_actor_id: string or null`

    Tagged ID (`user_`/`svac_`) of the actor that archived this issuer.

  - `check_jti: boolean`

    Whether the jwt-bearer exchange enforces single use of each `jti` (replay protection) for tokens from this issuer. Applies only to assertions that carry a `jti` claim; tokens without one are accepted without single-use enforcement.

  - `created_at: string`

    When this issuer was created.

    format: date-time

  - `created_by_actor_id: string or null`

    Tagged ID (`user_`/`svac_`) of the actor that created this issuer.

  - `issuer_url: string`

    The `iss` claim value. Incoming JWTs must match exactly.

  - `jwks: BetaJWKSDiscovery or BetaJWKSExplicitURL or BetaJWKSInline`

    How signing keys are obtained for signature verification.

    - `BetaJWKSDiscovery object`

      JWKS via the issuer's OIDC discovery document.

      - `type: "discovery"`

      - `ca_cert_pem: optional string or null`

        Optional custom CA (PEM) for TLS verification of the JWKS fetch.

        maxLength: 8192

      - `discovery_base: optional string or null`

        Set when the discovery URL differs from `issuer_url`.

    - `BetaJWKSExplicitURL object`

      JWKS fetched from a fixed endpoint.

      - `type: "explicit_url"`

      - `url: string`

        JWKS endpoint.

        minLength: 1

      - `ca_cert_pem: optional string or null`

        Optional custom CA (PEM) for TLS verification of the JWKS fetch.

        maxLength: 8192

    - `BetaJWKSInline object`

      JWKS supplied directly; no network fetch.

      - `type: "inline"`

      - `keys: array of map[unknown]`

        Inline JWK objects.

        minItems: 1

  - `jwks_polling_disabled_at: string or null`

    If set, Anthropic's JWKS poller has paused polling for this issuer after repeated fetch failures. Once the upstream JWKS endpoint is fixed, re-enable polling by sending `jwks_polling_disabled: false` to the Update Federation Issuer endpoint. You may need a Console session for this if the issuer backs a rule with any scope other than `workspace:developer` or `workspace:inference`. See [Permissions and constraints](https://platform.claude.com/docs/en/manage-claude/wif-admin-api?sdk=http#permissions-and-constraints).

    format: date-time

  - `max_jwt_lifetime_seconds: number`

    Maximum allowed iat→exp spread for assertions from this issuer (1-176400 seconds, i.e. up to 49h). Assertions must carry both `iat` and `exp`; a missing `iat` is rejected.

  - `name: string`

    Admin-chosen slug identifier.

  - `poll_status: BetaFederationIssuerPollStatus or null`

    Live state of Anthropic's JWKS polling for this issuer. Populated in both single-issuer and list responses, including for archived issuers. Typically null for inline-key issuers (which are not polled), when poll status is temporarily unavailable, or before polling has started.

    - `consecutive_failures: number`

      Consecutive fetch failures since the last success.

    - `last_fetched_at: string or null`

      When the last successful fetch completed.

      format: date-time

    - `next_poll_at: string or null`

      When the next fetch is scheduled. Null if paused.

      format: date-time

  - `updated_at: string`

    When this issuer was last updated.

    format: date-time

  - `updated_by_actor_id: string or null`

    Tagged ID (`user_`/`svac_`) of the actor that last updated this issuer.

- `next_page: string or null`

  Opaque cursor for the next page, or null if there are no more results.
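
To walk every page, a client can pass each response's `next_page` back as the `page` query parameter until it is null. A minimal sketch, assuming the hypothetical helpers `fetch_page` and `list_all_issuer_ids` and an `org:admin` OAuth access token in the hypothetical `ANTHROPIC_OAUTH_TOKEN` variable; the text-based JSON extraction is a simplification that a real JSON parser would handle more robustly.

```bash
# Hypothetical helper: fetch one page; $1 is the cursor (empty for the first page).
fetch_page() {
  if [ -n "$1" ]; then set -- --data-urlencode "page=$1"; else set --; fi
  # -G sends the --data-urlencode values as the query string.
  curl -fsS -G https://api.anthropic.com/v1/organizations/federation_issuers \
    -H 'anthropic-version: 2026-10-21' \
    -H "Authorization: Bearer $ANTHROPIC_OAUTH_TOKEN" \
    --data-urlencode 'limit=100' \
    --data-urlencode 'include_archived=true' "$@"
}

# Hypothetical helper: print every issuer ID, one per line.
list_all_issuer_ids() {
  cursor=""
  while :; do
    body=$(fetch_page "$cursor") || return 1
    printf '%s\n' "$body" |
      grep -o '"id"[[:space:]]*:[[:space:]]*"fdis_[^"]*"' | cut -d'"' -f4 || true
    # A null next_page does not match the quoted pattern, leaving cursor empty.
    cursor=$(printf '%s' "$body" | tr -d '\n' |
      sed -n 's/.*"next_page"[[:space:]]*:[[:space:]]*"\([^"]*\)".*/\1/p')
    [ -n "$cursor" ] || break
  done
}
```

The cursor is opaque, so the sketch URL-encodes it and passes it back unchanged.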

#### Example

```bash
curl https://api.anthropic.com/v1/organizations/federation_issuers \
    -H 'anthropic-version: 2026-10-21' \
    -H "Authorization: Bearer $ANTHROPIC_API_KEY"
```

##### Response (200)

```json
{
  "data": [
    {
      "id": "fdis_01SDCCSbTxrXDpWc1phhtcfK",
      "archived_at": "2019-12-27T18:11:19.117Z",
      "archived_by_actor_id": "archived_by_actor_id",
      "check_jti": true,
      "created_at": "2024-10-30T23:58:27.427722Z",
      "created_by_actor_id": "created_by_actor_id",
      "issuer_url": "https://token.actions.githubusercontent.com",
      "jwks": {
        "type": "discovery",
        "ca_cert_pem": "ca_cert_pem",
        "discovery_base": "discovery_base"
      },
      "jwks_polling_disabled_at": "2019-12-27T18:11:19.117Z",
      "max_jwt_lifetime_seconds": 0,
      "name": "github-actions",
      "poll_status": {
        "consecutive_failures": 0,
        "last_fetched_at": "2019-12-27T18:11:19.117Z",
        "next_poll_at": "2019-12-27T18:11:19.117Z"
      },
      "type": "federation_issuer",
      "updated_at": "2024-10-30T23:58:27.427722Z",
      "updated_by_actor_id": "updated_by_actor_id"
    }
  ],
  "next_page": "next_page"
}
```

### Get Federation Issuer

**GET** `/v1/organizations/federation_issuers/{federation_issuer_id}`

**Requires an OAuth access token with the `org:admin` scope**, from `ant auth login --scope org:admin` or a workload identity federation rule; Admin API keys are not accepted. See [Manage WIF with the Admin API](https://platform.claude.com/docs/en/manage-claude/wif-admin-api?sdk=http).

Retrieve a federation issuer by its ID (`fdis_...`).

#### Path parameters

- `federation_issuer_id: string`

  ID of the federation issuer.

#### Headers

- `"anthropic-version": optional string`

  The version of the Claude API you want to use.

  See [versioning and version history](https://platform.claude.com/docs/en/api/versioning?sdk=http) for details.

- `"anthropic-beta": optional array of AnthropicBeta`

  Optional header to specify the beta version(s) you want to use.

  - `string`

  - `"computer-use-2024-10-22"`

  - `"computer-use-2025-01-24"`

  - `"output-128k-2025-02-19"`

  - `"mcp-client-2025-04-04"`

  - `"mcp-client-2025-11-20"`

  - `"dev-full-thinking-2025-05-14"`

  - `"interleaved-thinking-2025-05-14"`

  - `"code-execution-2025-05-22"`

  - `"context-1m-2025-08-07"`

  - `"context-management-2025-06-27"`

  - `"model-context-window-exceeded-2025-08-26"`

  - `"fast-mode-2026-02-01"`

  - `"output-300k-2026-03-24"`

  - `"user-profiles-2026-03-24"`

  - `"user-profiles-2026-08-18"`

  - `"user-profiles-2026-09-04"`

  - `"advisor-tool-2026-03-01"`

  - `"managed-agents-2026-04-01"`

  - `"dreaming-2026-04-21"`

  - `"thinking-token-count-2026-05-13"`

  - `"server-side-fallback-2026-06-01"`

  - `"server-side-fallback-2026-07-01"`

  - `"fallback-credit-2026-06-01"`

  - `"fallback-credit-2026-07-01"`

  - `"agent-memory-2026-07-22"`

  - `"mid-conversation-tool-changes-2026-07-01"`

  - `"compact-2026-01-12"`

  - `"computer-use-2025-11-24"`

  - `"mcp-tunnels-2026-06-22"`

  - `"structured-outputs-2025-11-13"`

  - `"task-budgets-2026-03-13"`

  - `"thinking-display-updates-2026-08-18"`

  - `"mid-conversation-output-config-2026-07-01"`

  - `"thinking-binding-controls-2026-08-01"`

  - `"mid-conversation-system-clear-at-2026-08-21"`

  - `"compact-2026-09-04"`

  - `"inline-tools-2026-09-15"`

  - `"mcp-client-2026-09-15"`

  - `"ce-plugins-2026-09-01"`

  - `"spend-limit-reads-2026-09-26"`

  - `"telemetry-destinations-2026-08-11"`

  - `"webhooks-2026-10-07"`

  - `"admin-user-sign-out-2026-10-08"`

  - `"message-threads-2026-08-12"`

  - `"analytics-usage-cost-2026-08-24"`

  - `"experimental-claude-tag-2026-10-21"`

  - `"admin-ip-allowlist-2026-10-22"`

  - `"ce-claude-code-managed-settings-2026-10-06"`

  - `"ce-connectors-2026-09-16"`

  - `"ce-project-tags-2026-10-09"`

  - `"efs-2026-10-01"`

  - `"google-managed-data-controls-2026-09-01"`

  - `"mcp-client-2026-11-21"`

  - `"platform-efs-attestation-2026-11-05"`

  - `"resumption-2026-10-08"`

  - `"thinking-display-titles-2026-12-01"`

  - `"user-profiles-billing-2026-10-01"`

#### Returns

- `BetaFederationIssuer object`

  Registered external OIDC identity provider.

  Records an external IdP the organization trusts for the RFC 7523
  jwt-bearer grant. The `issuer_url` must match the JWT `iss` claim exactly.

  - `type: "federation_issuer"`

    default: federation_issuer

  - `id: string`

    Tagged ID of the federation issuer.

  - `archived_at: string or null`

    If set, all rules referencing this issuer reject token exchange.

    format: date-time

  - `archived_by_actor_id: string or null`

    Tagged ID (`user_`/`svac_`) of the actor that archived this issuer.

  - `check_jti: boolean`

    Whether the jwt-bearer exchange enforces single use of each `jti` (replay protection) for tokens from this issuer. Applies only to assertions that carry a `jti` claim; tokens without one are accepted without single-use enforcement.

  - `created_at: string`

    When this issuer was created.

    format: date-time

  - `created_by_actor_id: string or null`

    Tagged ID (`user_`/`svac_`) of the actor that created this issuer.

  - `issuer_url: string`

    The `iss` claim value. Incoming JWTs must match exactly.

  - `jwks: BetaJWKSDiscovery or BetaJWKSExplicitURL or BetaJWKSInline`

    How signing keys are obtained for signature verification.

    - `BetaJWKSDiscovery object`

      JWKS via the issuer's OIDC discovery document.

      - `type: "discovery"`

      - `ca_cert_pem: optional string or null`

        Optional custom CA (PEM) for TLS verification of the JWKS fetch.

        maxLength: 8192

      - `discovery_base: optional string or null`

        Set when the discovery URL differs from `issuer_url`.

    - `BetaJWKSExplicitURL object`

      JWKS fetched from a fixed endpoint.

      - `type: "explicit_url"`

      - `url: string`

        JWKS endpoint.

        minLength: 1

      - `ca_cert_pem: optional string or null`

        Optional custom CA (PEM) for TLS verification of the JWKS fetch.

        maxLength: 8192

    - `BetaJWKSInline object`

      JWKS supplied directly; no network fetch.

      - `type: "inline"`

      - `keys: array of map[unknown]`

        Inline JWK objects.

        minItems: 1

  - `jwks_polling_disabled_at: string or null`

    If set, Anthropic's JWKS poller has paused polling for this issuer after repeated fetch failures. Once the upstream JWKS endpoint is fixed, re-enable polling by sending `jwks_polling_disabled: false` to the Update Federation Issuer endpoint. You may need a Console session for this if the issuer backs a rule with any scope other than `workspace:developer` or `workspace:inference`. See [Permissions and constraints](https://platform.claude.com/docs/en/manage-claude/wif-admin-api?sdk=http#permissions-and-constraints).

    format: date-time

  - `max_jwt_lifetime_seconds: number`

    Maximum allowed iat→exp spread for assertions from this issuer (1-176400 seconds, i.e. up to 49h). Assertions must carry both `iat` and `exp`; a missing `iat` is rejected.

  - `name: string`

    Admin-chosen slug identifier.

  - `poll_status: BetaFederationIssuerPollStatus or null`

    Live state of Anthropic's JWKS polling for this issuer. Populated in both single-issuer and list responses, including for archived issuers. Typically null for inline-key issuers (which are not polled), when poll status is temporarily unavailable, or before polling has started.

    - `consecutive_failures: number`

      Consecutive fetch failures since the last success.

    - `last_fetched_at: string or null`

      When the last successful fetch completed.

      format: date-time

    - `next_poll_at: string or null`

      When the next fetch is scheduled. Null if paused.

      format: date-time

  - `updated_at: string`

    When this issuer was last updated.

    format: date-time

  - `updated_by_actor_id: string or null`

    Tagged ID (`user_`/`svac_`) of the actor that last updated this issuer.
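
The `archived_at`, `jwks_polling_disabled_at`, and `poll_status` fields together give a rough picture of an issuer's health. One possible summary is sketched here; the helpers `get_issuer` and `issuer_health`, the status labels, their precedence, and the `ANTHROPIC_OAUTH_TOKEN` variable (an `org:admin` OAuth access token) are assumptions for illustration.

```bash
# Hypothetical helper: get_issuer FEDERATION_ISSUER_ID
get_issuer() {
  curl -fsS "https://api.anthropic.com/v1/organizations/federation_issuers/$1" \
    -H 'anthropic-version: 2026-10-21' \
    -H "Authorization: Bearer $ANTHROPIC_OAUTH_TOKEN"
}

# Hypothetical helper: reduce one issuer JSON object to a status label.
issuer_health() {
  # Strip whitespace so the patterns match compact and pretty-printed JSON alike.
  json=$(printf '%s' "$1" | tr -d '[:space:]')
  case "$json" in
    *'"archived_at":"'*)              echo archived ;;        # exchanges rejected
    *'"jwks_polling_disabled_at":"'*) echo paused ;;          # polling stopped
    *'"poll_status":null'*)           echo no-poll-status ;;  # e.g. inline keys
    *'"consecutive_failures":0,'*|*'"consecutive_failures":0}'*) echo ok ;;
    *)                                echo failing ;;
  esac
}

# Usage:
# issuer_health "$(get_issuer "$FEDERATION_ISSUER_ID")"
```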

#### Example

```bash
curl https://api.anthropic.com/v1/organizations/federation_issuers/$FEDERATION_ISSUER_ID \
    -H 'anthropic-version: 2026-10-21' \
    -H "Authorization: Bearer $ANTHROPIC_API_KEY"
```

##### Response (200)

```json
{
  "id": "fdis_01SDCCSbTxrXDpWc1phhtcfK",
  "archived_at": "2019-12-27T18:11:19.117Z",
  "archived_by_actor_id": "archived_by_actor_id",
  "check_jti": true,
  "created_at": "2024-10-30T23:58:27.427722Z",
  "created_by_actor_id": "created_by_actor_id",
  "issuer_url": "https://token.actions.githubusercontent.com",
  "jwks": {
    "type": "discovery",
    "ca_cert_pem": "ca_cert_pem",
    "discovery_base": "discovery_base"
  },
  "jwks_polling_disabled_at": "2019-12-27T18:11:19.117Z",
  "max_jwt_lifetime_seconds": 0,
  "name": "github-actions",
  "poll_status": {
    "consecutive_failures": 0,
    "last_fetched_at": "2019-12-27T18:11:19.117Z",
    "next_poll_at": "2019-12-27T18:11:19.117Z"
  },
  "type": "federation_issuer",
  "updated_at": "2024-10-30T23:58:27.427722Z",
  "updated_by_actor_id": "updated_by_actor_id"
}
```

### Update Federation Issuer

**POST** `/v1/organizations/federation_issuers/{federation_issuer_id}`

**Requires an OAuth access token with the `org:admin` scope**, from `ant auth login --scope org:admin` or a workload identity federation rule; Admin API keys are not accepted. See [Manage WIF with the Admin API](https://platform.claude.com/docs/en/manage-claude/wif-admin-api?sdk=http).

Partially update a federation issuer.

Setting `jwks` replaces the entire JWKS configuration. Archived issuers
cannot be updated: the request returns 400. Create a new issuer instead.

To update an issuer that backs a rule with a scope other than
`workspace:developer` or `workspace:inference`, you may need a Console
session. See [Permissions and
constraints](https://platform.claude.com/docs/en/manage-claude/wif-admin-api?sdk=http#permissions-and-constraints).
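
Because `jwks` is replaced as a whole, an update that moves the JWKS URL should presumably resend any `ca_cert_pem` that is still needed. A minimal sketch, assuming the hypothetical helper `set_jwks_url`, a local PEM file, an `example.com` URL, and an `org:admin` OAuth access token in the hypothetical `ANTHROPIC_OAUTH_TOKEN` variable:

```bash
# Hypothetical helper: set_jwks_url ISSUER_ID JWKS_URL CA_PEM_FILE
set_jwks_url() {
  # Turn each line break in the PEM into a literal \n so it fits in a JSON string.
  pem=$(awk '{ printf "%s\\n", $0 }' "$3") || return 1
  # Send the complete jwks object, including the CA, in one request.
  body=$(printf '{"jwks":{"type":"explicit_url","url":"%s","ca_cert_pem":"%s"}}' \
    "$2" "$pem")
  curl -fsS "https://api.anthropic.com/v1/organizations/federation_issuers/$1" \
    -H 'Content-Type: application/json' \
    -H 'anthropic-version: 2026-10-21' \
    -H "Authorization: Bearer $ANTHROPIC_OAUTH_TOKEN" \
    -d "$body"
}

# Usage (hypothetical URL and file):
# set_jwks_url "$FEDERATION_ISSUER_ID" https://keys.example.com/jwks.json ca.pem
```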

#### Path parameters

- `federation_issuer_id: string`

  ID of the federation issuer to update.

#### Headers

- `"anthropic-version": optional string`

  The version of the Claude API you want to use.

  See [versioning and version history](https://platform.claude.com/docs/en/api/versioning?sdk=http) for details.

- `"anthropic-beta": optional array of AnthropicBeta`

  Optional header to specify the beta version(s) you want to use.

  - `string`

  - `"computer-use-2024-10-22"`

  - `"computer-use-2025-01-24"`

  - `"output-128k-2025-02-19"`

  - `"mcp-client-2025-04-04"`

  - `"mcp-client-2025-11-20"`

  - `"dev-full-thinking-2025-05-14"`

  - `"interleaved-thinking-2025-05-14"`

  - `"code-execution-2025-05-22"`

  - `"context-1m-2025-08-07"`

  - `"context-management-2025-06-27"`

  - `"model-context-window-exceeded-2025-08-26"`

  - `"fast-mode-2026-02-01"`

  - `"output-300k-2026-03-24"`

  - `"user-profiles-2026-03-24"`

  - `"user-profiles-2026-08-18"`

  - `"user-profiles-2026-09-04"`

  - `"advisor-tool-2026-03-01"`

  - `"managed-agents-2026-04-01"`

  - `"dreaming-2026-04-21"`

  - `"thinking-token-count-2026-05-13"`

  - `"server-side-fallback-2026-06-01"`

  - `"server-side-fallback-2026-07-01"`

  - `"fallback-credit-2026-06-01"`

  - `"fallback-credit-2026-07-01"`

  - `"agent-memory-2026-07-22"`

  - `"mid-conversation-tool-changes-2026-07-01"`

  - `"compact-2026-01-12"`

  - `"computer-use-2025-11-24"`

  - `"mcp-tunnels-2026-06-22"`

  - `"structured-outputs-2025-11-13"`

  - `"task-budgets-2026-03-13"`

  - `"thinking-display-updates-2026-08-18"`

  - `"mid-conversation-output-config-2026-07-01"`

  - `"thinking-binding-controls-2026-08-01"`

  - `"mid-conversation-system-clear-at-2026-08-21"`

  - `"compact-2026-09-04"`

  - `"inline-tools-2026-09-15"`

  - `"mcp-client-2026-09-15"`

  - `"ce-plugins-2026-09-01"`

  - `"spend-limit-reads-2026-09-26"`

  - `"telemetry-destinations-2026-08-11"`

  - `"webhooks-2026-10-07"`

  - `"admin-user-sign-out-2026-10-08"`

  - `"message-threads-2026-08-12"`

  - `"analytics-usage-cost-2026-08-24"`

  - `"experimental-claude-tag-2026-10-21"`

  - `"admin-ip-allowlist-2026-10-22"`

  - `"ce-claude-code-managed-settings-2026-10-06"`

  - `"ce-connectors-2026-09-16"`

  - `"ce-project-tags-2026-10-09"`

  - `"efs-2026-10-01"`

  - `"google-managed-data-controls-2026-09-01"`

  - `"mcp-client-2026-11-21"`

  - `"platform-efs-attestation-2026-11-05"`

  - `"resumption-2026-10-08"`

  - `"thinking-display-titles-2026-12-01"`

  - `"user-profiles-billing-2026-10-01"`

#### Body parameters

- `check_jti: optional boolean or null`

  Whether the jwt-bearer exchange enforces single use of each `jti` (replay protection) for tokens from this issuer. Applies only to assertions that carry a `jti` claim; tokens without one are accepted without single-use enforcement.

- `issuer_url: optional string or null`

  Replaces the `iss` claim value to match against. For discovery-mode issuers without a `discovery_base`, this is also the URL Anthropic fetches the OIDC discovery document and signing keys from, so changing it repoints the JWKS source. Changing the issuer URL to a well-known shared platform is rejected while any live rule under this issuer would not constrain tenant identity.

  minLength: 1

- `jwks: optional BetaJWKSDiscovery or BetaJWKSExplicitURL or BetaJWKSInline or null`

  Replaces the entire JWKS configuration.

  - `BetaJWKSDiscovery object`

    JWKS via the issuer's OIDC discovery document.

    - `type: "discovery"`

    - `ca_cert_pem: optional string or null`

      Optional custom CA (PEM) for TLS verification of the JWKS fetch.

      maxLength: 8192

    - `discovery_base: optional string or null`

      Set when the discovery URL differs from `issuer_url`.

  - `BetaJWKSExplicitURL object`

    JWKS fetched from a fixed endpoint.

    - `type: "explicit_url"`

    - `url: string`

      JWKS endpoint.

      minLength: 1

    - `ca_cert_pem: optional string or null`

      Optional custom CA (PEM) for TLS verification of the JWKS fetch.

      maxLength: 8192

  - `BetaJWKSInline object`

    JWKS supplied directly; no network fetch.

    - `type: "inline"`

    - `keys: array of map[unknown]`

      Inline JWK objects.

      minItems: 1

- `jwks_polling_disabled: optional boolean or null`

  Send `false` to re-enable polling after the system has paused it. Polling can only be paused automatically, so `true` is rejected.

- `max_jwt_lifetime_seconds: optional number or null`

  Maximum allowed iat→exp spread for assertions from this issuer (1-176400 seconds, i.e. up to 49h). Assertions must carry both `iat` and `exp`; a missing `iat` is rejected.

  minimum: 1, maximum: 176400

- `name: optional string or null`

  Replaces the slug identifier (lowercase, digits, hyphens). Unique within the organization; a duplicate name returns 409.

  minLength: 1, maxLength: 255
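
The `max_jwt_lifetime_seconds` check can be approximated locally before you lower the limit on a live issuer. This is a minimal sketch, not the server's implementation: the helper name `assertion_lifetime_ok` is hypothetical, and it assumes a span exactly equal to the limit is accepted.

```bash
# Hypothetical helper: approximate the iat/exp span check locally.
# Usage: assertion_lifetime_ok IAT EXP MAX_JWT_LIFETIME_SECONDS
assertion_lifetime_ok() {
  iat=$1
  exp=$2
  max=$3

  # Assertions must carry both claims.
  if [ -z "$iat" ] || [ -z "$exp" ]; then
    echo "rejected: missing iat or exp"
    return 1
  fi

  span=$((exp - iat))
  # Assumption: the limit is inclusive (span == max passes).
  if [ "$span" -gt "$max" ]; then
    echo "rejected: span ${span}s exceeds ${max}s"
    return 1
  fi
  echo "ok: span ${span}s"
}

# A one-hour assertion checked against the 49-hour maximum.
assertion_lifetime_ok 1700000000 1700003600 176400  # prints "ok: span 3600s"
```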

#### Returns

- `BetaFederationIssuer object`

  Registered external OIDC identity provider.

  Records an external IdP the organization trusts for the RFC 7523
  jwt-bearer grant. The `issuer_url` must match the JWT `iss` claim exactly.

  - `type: "federation_issuer"`

    default: federation_issuer

  - `id: string`

    Tagged ID of the federation issuer.

  - `archived_at: string or null`

    If set, all rules referencing this issuer reject token exchange.

    format: date-time

  - `archived_by_actor_id: string or null`

    Tagged ID (`user_`/`svac_`) of the actor that archived this issuer.

  - `check_jti: boolean`

    Whether the jwt-bearer exchange enforces JTI single-use (replay protection) for tokens from this issuer. Applies only to assertions carrying a `jti` claim; tokens without one are accepted without single-use enforcement.

  - `created_at: string`

    When this issuer was created.

    format: date-time

  - `created_by_actor_id: string or null`

    Tagged ID (`user_`/`svac_`) of the actor that created this issuer.

  - `issuer_url: string`

    The `iss` claim value. An incoming JWT's `iss` must match it exactly.

  - `jwks: BetaJWKSDiscovery or BetaJWKSExplicitURL or BetaJWKSInline`

    How signing keys are obtained for signature verification.

    - `BetaJWKSDiscovery object`

      JWKS via the issuer's OIDC discovery document.

      - `type: "discovery"`

      - `ca_cert_pem: optional string or null`

        Optional custom CA (PEM) for TLS verification of the JWKS fetch.

        maxLength: 8192

      - `discovery_base: optional string or null`

        Set when the discovery URL differs from `issuer_url`.

    - `BetaJWKSExplicitURL object`

      JWKS fetched from a fixed endpoint.

      - `type: "explicit_url"`

      - `url: string`

        JWKS endpoint.

        minLength: 1

      - `ca_cert_pem: optional string or null`

        Optional custom CA (PEM) for TLS verification of the JWKS fetch.

        maxLength: 8192

    - `BetaJWKSInline object`

      JWKS supplied directly; no network fetch.

      - `type: "inline"`

      - `keys: array of map[unknown]`

        Inline JWK objects.

        minItems: 1

  - `jwks_polling_disabled_at: string or null`

    If set, Anthropic's JWKS poller has paused polling for this issuer after repeated fetch failures. Re-enable by sending `jwks_polling_disabled: false` via the issuer update endpoint (POST) once the upstream JWKS endpoint is fixed. You may need a Console session for this if the issuer backs a rule with any scope other than `workspace:developer` or `workspace:inference`. See [Permissions and constraints](https://platform.claude.com/docs/en/manage-claude/wif-admin-api?sdk=http#permissions-and-constraints).

    format: date-time

  - `max_jwt_lifetime_seconds: number`

    Maximum allowed iat→exp spread for assertions from this issuer (1-176400 seconds, i.e. up to 49h). Assertions must carry both `iat` and `exp`; a missing `iat` is rejected.

  - `name: string`

    Admin-chosen slug identifier.

  - `poll_status: BetaFederationIssuerPollStatus or null`

    Live state of Anthropic's JWKS polling for this issuer. Populated on both single-issuer retrieval and list responses, including archived issuers. Typically null for inline-key issuers (no polling), or when poll status is temporarily unavailable or polling has not started yet.

    - `consecutive_failures: number`

      Consecutive fetch failures since the last success.

    - `last_fetched_at: string or null`

      When the last successful fetch completed.

      format: date-time

    - `next_poll_at: string or null`

      When the next fetch is scheduled. Null if paused.

      format: date-time

  - `updated_at: string`

    When this issuer was last updated.

    format: date-time

  - `updated_by_actor_id: string or null`

    Tagged ID (`user_`/`svac_`) of the actor that last updated this issuer.
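
When `jwks_polling_disabled_at` is set and the upstream JWKS endpoint has been fixed, polling can be resumed with a one-field update. A minimal sketch follows; the function name and the `ANTHROPIC_OAUTH_TOKEN` variable (holding an `org:admin` OAuth access token) are hypothetical, and it assumes fields omitted from the body are left unchanged.

```bash
# Hypothetical helper: resume JWKS polling for a paused issuer.
# Assumes ANTHROPIC_OAUTH_TOKEN (placeholder name) holds an org:admin OAuth token.
# Usage: resume_jwks_polling FEDERATION_ISSUER_ID
resume_jwks_polling() {
  # -d makes curl send a POST; false is the only accepted value for this field.
  curl -sS "https://api.anthropic.com/v1/organizations/federation_issuers/$1" \
    -H 'Content-Type: application/json' \
    -H 'anthropic-version: 2026-10-21' \
    -H "Authorization: Bearer $ANTHROPIC_OAUTH_TOKEN" \
    -d '{"jwks_polling_disabled": false}'
}
```

After the call, `poll_status.next_poll_at` is a reasonable field to watch, since it is null while polling is paused.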

#### Errors

Any method can also return the general [HTTP errors](https://platform.claude.com/docs/en/api/errors?sdk=http).

Each code below is the value of `error.details.error_code` in the response body.

- `sandbox_egress_restricted` (HTTP status 403)

  The request came from a Claude sandbox with restricted network access, which is not allowed to make this request. Send it from outside the sandbox, or from a sandbox with unrestricted network access.
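
A script can branch on this code by reading it from the response body. This sketch assumes `jq` is installed; the helper name `error_code` is hypothetical, and only the `error.details.error_code` path comes from this page.

```bash
# Hypothetical helper: print error.details.error_code from a JSON body on stdin.
# Prints nothing when the field is absent. Assumes jq is installed.
error_code() {
  jq -r '.error.details.error_code // empty'
}
```

For example, pipe a saved response through `error_code` and compare the result with `sandbox_egress_restricted`.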

#### Example

```bash
curl https://api.anthropic.com/v1/organizations/federation_issuers/$FEDERATION_ISSUER_ID \
    -H 'Content-Type: application/json' \
    -H 'anthropic-version: 2026-10-21' \
    -H "Authorization: Bearer $ANTHROPIC_API_KEY" \
    -d '{}'
```

##### Response (200)

```json
{
  "id": "fdis_01SDCCSbTxrXDpWc1phhtcfK",
  "archived_at": "2019-12-27T18:11:19.117Z",
  "archived_by_actor_id": "archived_by_actor_id",
  "check_jti": true,
  "created_at": "2024-10-30T23:58:27.427722Z",
  "created_by_actor_id": "created_by_actor_id",
  "issuer_url": "https://token.actions.githubusercontent.com",
  "jwks": {
    "type": "discovery",
    "ca_cert_pem": "ca_cert_pem",
    "discovery_base": "discovery_base"
  },
  "jwks_polling_disabled_at": "2019-12-27T18:11:19.117Z",
  "max_jwt_lifetime_seconds": 0,
  "name": "github-actions",
  "poll_status": {
    "consecutive_failures": 0,
    "last_fetched_at": "2019-12-27T18:11:19.117Z",
    "next_poll_at": "2019-12-27T18:11:19.117Z"
  },
  "type": "federation_issuer",
  "updated_at": "2024-10-30T23:58:27.427722Z",
  "updated_by_actor_id": "updated_by_actor_id"
}
```
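
To switch an issuer to a fixed JWKS endpoint, send a complete `jwks` object of type `explicit_url`. A minimal sketch follows; the function name and the `ANTHROPIC_OAUTH_TOKEN` variable (holding an `org:admin` OAuth access token) are hypothetical, and the URL is assumed to contain no characters that need JSON escaping.

```bash
# Hypothetical helper: point an issuer at a fixed JWKS URL.
# Assumes ANTHROPIC_OAUTH_TOKEN (placeholder name) holds an org:admin OAuth token.
# Usage: set_explicit_jwks FEDERATION_ISSUER_ID JWKS_URL
set_explicit_jwks() {
  # Assumption: JWKS_URL has no quotes or backslashes, so it is not escaped.
  body=$(printf '{"jwks": {"type": "explicit_url", "url": "%s"}}' "$2")
  curl -sS "https://api.anthropic.com/v1/organizations/federation_issuers/$1" \
    -H 'Content-Type: application/json' \
    -H 'anthropic-version: 2026-10-21' \
    -H "Authorization: Bearer $ANTHROPIC_OAUTH_TOKEN" \
    -d "$body"
}
```

Because `jwks` is replaced as a whole, include `ca_cert_pem` in the new object if the endpoint still needs a custom CA.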

### Archive Federation Issuer

**POST** `/v1/organizations/federation_issuers/{federation_issuer_id}/archive`

**Requires an OAuth access token with the `org:admin` scope**, from `ant auth login --scope org:admin` or a workload identity federation rule; Admin API keys are not accepted. See [Manage WIF with the Admin API](https://platform.claude.com/docs/en/manage-claude/wif-admin-api?sdk=http).

Archive a federation issuer.

This operation is idempotent: re-archiving returns the issuer with its
original `archived_at`. The request is rejected with 400 if any live
(non-archived) federation rule still references the issuer, so archive
those rules first. A rule's issuer cannot be changed; to keep a rule's
behavior, recreate it against another issuer.
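
A cleanup script might distinguish these outcomes by HTTP status. This is a minimal sketch: the function name and the `ANTHROPIC_OAUTH_TOKEN` variable (holding an `org:admin` OAuth access token) are hypothetical, and treating 400 as "live rules remain" is an assumption, since a 400 may have other causes.

```bash
# Hypothetical helper: archive an issuer and report the outcome.
# Assumes ANTHROPIC_OAUTH_TOKEN (placeholder name) holds an org:admin OAuth token.
# Usage: archive_issuer FEDERATION_ISSUER_ID
archive_issuer() {
  # Discard the body and capture only the HTTP status code.
  http_status=$(curl -sS -o /dev/null -w '%{http_code}' -X POST \
    "https://api.anthropic.com/v1/organizations/federation_issuers/$1/archive" \
    -H 'Content-Length: 0' \
    -H 'anthropic-version: 2026-10-21' \
    -H "Authorization: Bearer $ANTHROPIC_OAUTH_TOKEN")

  case $http_status in
    200) echo "archived" ;;  # also returned when already archived
    # Assumption: a 400 here most likely means live rules still reference it.
    400) echo "blocked: check for live rules"; return 1 ;;
    *)   echo "failed: HTTP $http_status"; return 1 ;;
  esac
}
```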

#### Path parameters

- `federation_issuer_id: string`

  ID of the federation issuer to archive.

#### Headers

- `"anthropic-version": optional string`

  The version of the Claude API you want to use.

  Read more about versioning and our version history [here](https://platform.claude.com/docs/en/api/versioning?sdk=http).

- `"anthropic-beta": optional array of AnthropicBeta`

  Optional header to specify the beta version(s) you want to use.

  - `string`

  - `"computer-use-2024-10-22"`

  - `"computer-use-2025-01-24"`

  - `"output-128k-2025-02-19"`

  - `"mcp-client-2025-04-04"`

  - `"mcp-client-2025-11-20"`

  - `"dev-full-thinking-2025-05-14"`

  - `"interleaved-thinking-2025-05-14"`

  - `"code-execution-2025-05-22"`

  - `"context-1m-2025-08-07"`

  - `"context-management-2025-06-27"`

  - `"model-context-window-exceeded-2025-08-26"`

  - `"fast-mode-2026-02-01"`

  - `"output-300k-2026-03-24"`

  - `"user-profiles-2026-03-24"`

  - `"user-profiles-2026-08-18"`

  - `"user-profiles-2026-09-04"`

  - `"advisor-tool-2026-03-01"`

  - `"managed-agents-2026-04-01"`

  - `"dreaming-2026-04-21"`

  - `"thinking-token-count-2026-05-13"`

  - `"server-side-fallback-2026-06-01"`

  - `"server-side-fallback-2026-07-01"`

  - `"fallback-credit-2026-06-01"`

  - `"fallback-credit-2026-07-01"`

  - `"agent-memory-2026-07-22"`

  - `"mid-conversation-tool-changes-2026-07-01"`

  - `"compact-2026-01-12"`

  - `"computer-use-2025-11-24"`

  - `"mcp-tunnels-2026-06-22"`

  - `"structured-outputs-2025-11-13"`

  - `"task-budgets-2026-03-13"`

  - `"thinking-display-updates-2026-08-18"`

  - `"mid-conversation-output-config-2026-07-01"`

  - `"thinking-binding-controls-2026-08-01"`

  - `"mid-conversation-system-clear-at-2026-08-21"`

  - `"compact-2026-09-04"`

  - `"inline-tools-2026-09-15"`

  - `"mcp-client-2026-09-15"`

  - `"ce-plugins-2026-09-01"`

  - `"spend-limit-reads-2026-09-26"`

  - `"telemetry-destinations-2026-08-11"`

  - `"webhooks-2026-10-07"`

  - `"admin-user-sign-out-2026-10-08"`

  - `"message-threads-2026-08-12"`

  - `"analytics-usage-cost-2026-08-24"`

  - `"experimental-claude-tag-2026-10-21"`

  - `"admin-ip-allowlist-2026-10-22"`

  - `"ce-claude-code-managed-settings-2026-10-06"`

  - `"ce-connectors-2026-09-16"`

  - `"ce-project-tags-2026-10-09"`

  - `"efs-2026-10-01"`

  - `"google-managed-data-controls-2026-09-01"`

  - `"mcp-client-2026-11-21"`

  - `"platform-efs-attestation-2026-11-05"`

  - `"resumption-2026-10-08"`

  - `"thinking-display-titles-2026-12-01"`

  - `"user-profiles-billing-2026-10-01"`

#### Returns

- `BetaFederationIssuer object`

  Registered external OIDC identity provider.

  Records an external IdP the organization trusts for the RFC 7523
  jwt-bearer grant. The `issuer_url` must match the JWT `iss` claim exactly.

  - `type: "federation_issuer"`

    default: federation_issuer

  - `id: string`

    Tagged ID of the federation issuer.

  - `archived_at: string or null`

    If set, all rules referencing this issuer reject token exchange.

    format: date-time

  - `archived_by_actor_id: string or null`

    Tagged ID (`user_`/`svac_`) of the actor that archived this issuer.

  - `check_jti: boolean`

    Whether the jwt-bearer exchange enforces JTI single-use (replay protection) for tokens from this issuer. Applies only to assertions carrying a `jti` claim; tokens without one are accepted without single-use enforcement.

  - `created_at: string`

    When this issuer was created.

    format: date-time

  - `created_by_actor_id: string or null`

    Tagged ID (`user_`/`svac_`) of the actor that created this issuer.

  - `issuer_url: string`

    The `iss` claim value. An incoming JWT's `iss` must match it exactly.

  - `jwks: BetaJWKSDiscovery or BetaJWKSExplicitURL or BetaJWKSInline`

    How signing keys are obtained for signature verification.

    - `BetaJWKSDiscovery object`

      JWKS via the issuer's OIDC discovery document.

      - `type: "discovery"`

      - `ca_cert_pem: optional string or null`

        Optional custom CA (PEM) for TLS verification of the JWKS fetch.

        maxLength: 8192

      - `discovery_base: optional string or null`

        Set when the discovery URL differs from `issuer_url`.

    - `BetaJWKSExplicitURL object`

      JWKS fetched from a fixed endpoint.

      - `type: "explicit_url"`

      - `url: string`

        JWKS endpoint.

        minLength: 1

      - `ca_cert_pem: optional string or null`

        Optional custom CA (PEM) for TLS verification of the JWKS fetch.

        maxLength: 8192

    - `BetaJWKSInline object`

      JWKS supplied directly; no network fetch.

      - `type: "inline"`

      - `keys: array of map[unknown]`

        Inline JWK objects.

        minItems: 1

  - `jwks_polling_disabled_at: string or null`

    If set, Anthropic's JWKS poller has paused polling for this issuer after repeated fetch failures. Re-enable by sending `jwks_polling_disabled: false` via the issuer update endpoint (POST) once the upstream JWKS endpoint is fixed. You may need a Console session for this if the issuer backs a rule with any scope other than `workspace:developer` or `workspace:inference`. See [Permissions and constraints](https://platform.claude.com/docs/en/manage-claude/wif-admin-api?sdk=http#permissions-and-constraints).

    format: date-time

  - `max_jwt_lifetime_seconds: number`

    Maximum allowed iat→exp spread for assertions from this issuer (1-176400 seconds, i.e. up to 49h). Assertions must carry both `iat` and `exp`; a missing `iat` is rejected.

  - `name: string`

    Admin-chosen slug identifier.

  - `poll_status: BetaFederationIssuerPollStatus or null`

    Live state of Anthropic's JWKS polling for this issuer. Populated on both single-issuer retrieval and list responses, including archived issuers. Typically null for inline-key issuers (no polling), or when poll status is temporarily unavailable or polling has not started yet.

    - `consecutive_failures: number`

      Consecutive fetch failures since the last success.

    - `last_fetched_at: string or null`

      When the last successful fetch completed.

      format: date-time

    - `next_poll_at: string or null`

      When the next fetch is scheduled. Null if paused.

      format: date-time

  - `updated_at: string`

    When this issuer was last updated.

    format: date-time

  - `updated_by_actor_id: string or null`

    Tagged ID (`user_`/`svac_`) of the actor that last updated this issuer.

#### Errors

Any method can also return the general [HTTP errors](https://platform.claude.com/docs/en/api/errors?sdk=http).

Each code below is the value of `error.details.error_code` in the response body.

- `sandbox_egress_restricted` (HTTP status 403)

  The request came from a Claude sandbox with restricted network access, which is not allowed to make this request. Send it from outside the sandbox, or from a sandbox with unrestricted network access.

#### Example

```bash
curl https://api.anthropic.com/v1/organizations/federation_issuers/$FEDERATION_ISSUER_ID/archive \
    -X POST \
    -H 'Content-Length: 0' \
    -H 'anthropic-version: 2026-10-21' \
    -H "Authorization: Bearer $ANTHROPIC_API_KEY"
```

##### Response (200)

```json
{
  "id": "fdis_01SDCCSbTxrXDpWc1phhtcfK",
  "archived_at": "2019-12-27T18:11:19.117Z",
  "archived_by_actor_id": "archived_by_actor_id",
  "check_jti": true,
  "created_at": "2024-10-30T23:58:27.427722Z",
  "created_by_actor_id": "created_by_actor_id",
  "issuer_url": "https://token.actions.githubusercontent.com",
  "jwks": {
    "type": "discovery",
    "ca_cert_pem": "ca_cert_pem",
    "discovery_base": "discovery_base"
  },
  "jwks_polling_disabled_at": "2019-12-27T18:11:19.117Z",
  "max_jwt_lifetime_seconds": 0,
  "name": "github-actions",
  "poll_status": {
    "consecutive_failures": 0,
    "last_fetched_at": "2019-12-27T18:11:19.117Z",
    "next_poll_at": "2019-12-27T18:11:19.117Z"
  },
  "type": "federation_issuer",
  "updated_at": "2024-10-30T23:58:27.427722Z",
  "updated_by_actor_id": "updated_by_actor_id"
}
```

## Federation › Rules

### Create Federation Rule

**POST** `/v1/organizations/federation_rules`

**Requires an OAuth access token with the `org:admin` scope**, from `ant auth login --scope org:admin` or a workload identity federation rule; Admin API keys are not accepted. See [Manage WIF with the Admin API](https://platform.claude.com/docs/en/manage-claude/wif-admin-api?sdk=http).

Create a federation rule owned by your organization.

The referenced issuer and the target service account must already exist
in the same organization; invalid references are rejected with a 400
error. The workspace reference is also validated, but workspace
membership is not checked at rule creation. Instead, token exchange
resolves a single enabled workspace per call and is rejected unless the
target service account is a member of that workspace (it is implicitly a
member of the default workspace).

Rules on well-known shared issuers (GitHub Actions, GitLab, Buildkite,
Terraform Cloud, Google) must constrain tenant identity via an
identity-bearing claim, a tenant-pinning subject prefix (such as
`repo:YOUR_ORG/...`), or a CEL condition referencing one of those
identity claims (e.g. `claims.repository_owner`).

With an OAuth token, you can manage rules whose `oauth_scope` is
`workspace:developer` or `workspace:inference`. For other scopes, you may
need a Console session. See
[Permissions and constraints](https://platform.claude.com/docs/en/manage-claude/wif-admin-api?sdk=http#permissions-and-constraints).
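
The three ways of constraining tenant identity map to three shapes of the `match` object. The sketch below prints one of each for a GitHub Actions issuer; the helper name `tenant_match` and the org `my-org` are hypothetical, and whether a given matcher counts as tenant-pinning is decided by the server.

```bash
# Hypothetical helper: print a "match" object that pins a GitHub organization.
# Assumption: ORG contains no characters that need JSON escaping.
# Usage: tenant_match claims|subject|condition ORG
tenant_match() {
  case $1 in
    # Exact match on an identity-bearing claim.
    claims)    printf '{"claims": {"repository_owner": "%s"}}\n' "$2" ;;
    # The trailing * makes this a prefix match on the sub claim.
    subject)   printf '{"subject_prefix": "repo:%s/*"}\n' "$2" ;;
    # CEL condition; inner quotes are escaped for JSON.
    condition) printf '{"condition": "claims.repository_owner == \\"%s\\""}\n' "$2" ;;
    *)         echo "unknown kind: $1" >&2; return 1 ;;
  esac
}

tenant_match subject my-org  # prints {"subject_prefix": "repo:my-org/*"}
```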

#### Headers

- `"anthropic-version": optional string`

  The version of the Claude API you want to use.

  Read more about versioning and our version history [here](https://platform.claude.com/docs/en/api/versioning?sdk=http).

- `"anthropic-beta": optional array of AnthropicBeta`

  Optional header to specify the beta version(s) you want to use.

  - `string`

  - `"computer-use-2024-10-22"`

  - `"computer-use-2025-01-24"`

  - `"output-128k-2025-02-19"`

  - `"mcp-client-2025-04-04"`

  - `"mcp-client-2025-11-20"`

  - `"dev-full-thinking-2025-05-14"`

  - `"interleaved-thinking-2025-05-14"`

  - `"code-execution-2025-05-22"`

  - `"context-1m-2025-08-07"`

  - `"context-management-2025-06-27"`

  - `"model-context-window-exceeded-2025-08-26"`

  - `"fast-mode-2026-02-01"`

  - `"output-300k-2026-03-24"`

  - `"user-profiles-2026-03-24"`

  - `"user-profiles-2026-08-18"`

  - `"user-profiles-2026-09-04"`

  - `"advisor-tool-2026-03-01"`

  - `"managed-agents-2026-04-01"`

  - `"dreaming-2026-04-21"`

  - `"thinking-token-count-2026-05-13"`

  - `"server-side-fallback-2026-06-01"`

  - `"server-side-fallback-2026-07-01"`

  - `"fallback-credit-2026-06-01"`

  - `"fallback-credit-2026-07-01"`

  - `"agent-memory-2026-07-22"`

  - `"mid-conversation-tool-changes-2026-07-01"`

  - `"compact-2026-01-12"`

  - `"computer-use-2025-11-24"`

  - `"mcp-tunnels-2026-06-22"`

  - `"structured-outputs-2025-11-13"`

  - `"task-budgets-2026-03-13"`

  - `"thinking-display-updates-2026-08-18"`

  - `"mid-conversation-output-config-2026-07-01"`

  - `"thinking-binding-controls-2026-08-01"`

  - `"mid-conversation-system-clear-at-2026-08-21"`

  - `"compact-2026-09-04"`

  - `"inline-tools-2026-09-15"`

  - `"mcp-client-2026-09-15"`

  - `"ce-plugins-2026-09-01"`

  - `"spend-limit-reads-2026-09-26"`

  - `"telemetry-destinations-2026-08-11"`

  - `"webhooks-2026-10-07"`

  - `"admin-user-sign-out-2026-10-08"`

  - `"message-threads-2026-08-12"`

  - `"analytics-usage-cost-2026-08-24"`

  - `"experimental-claude-tag-2026-10-21"`

  - `"admin-ip-allowlist-2026-10-22"`

  - `"ce-claude-code-managed-settings-2026-10-06"`

  - `"ce-connectors-2026-09-16"`

  - `"ce-project-tags-2026-10-09"`

  - `"efs-2026-10-01"`

  - `"google-managed-data-controls-2026-09-01"`

  - `"mcp-client-2026-11-21"`

  - `"platform-efs-attestation-2026-11-05"`

  - `"resumption-2026-10-08"`

  - `"thinking-display-titles-2026-12-01"`

  - `"user-profiles-billing-2026-10-01"`

#### Body parameters

- `issuer_id: string`

  Tagged ID of the federation issuer.

- `match: BetaFederationRuleMatch`

  Conditions the verified JWT must satisfy for this rule to apply. At least one of `subject_prefix` (other than a wildcard-only value like `*`), `claims`, or `condition` is required; `audience` alone is not sufficient, and neither is an `iss` entry in `claims` that equals the issuer's own `issuer_url`.

  - `audience: optional string or null`

    Exact match against the `aud` claim (any element, if `aud` is an array). When omitted, the JWT's `aud` must still equal Anthropic's expected audience for the issuer; setting this field overrides that default.

    maxLength: 1024

  - `claims: optional map[string] or null`

    Exact-match `{claim: value}` pairs against top-level claims. Only string-valued claims can be matched; use `condition` for non-string claims.

  - `condition: optional string or null`

    CEL expression over claims for logic the structural fields can't express. Must evaluate to a boolean and may reference only the `claims` variable; a constant-true expression (such as `true`) is rejected with 400.

    maxLength: 4096

  - `subject_prefix: optional string or null`

    Match the verified JWT `sub` claim. Exact match unless the value ends with `*`, in which case it is a prefix match. Example: `repo:my-org/my-repo:ref:refs/heads/main`.

    maxLength: 1024

- `name: string`

  Slug identifier (lowercase, digits, hyphens). Unique within the organization; a duplicate name returns 409.

  minLength: 1, maxLength: 255

- `oauth_scope: string`

  Space-separated OAuth scopes. With an OAuth token, you can set `workspace:developer` or `workspace:inference`. To set other scopes, such as `org:admin`, you may need a Console session. See [Permissions and constraints](https://platform.claude.com/docs/en/manage-claude/wif-admin-api?sdk=http#permissions-and-constraints).

  minLength: 1

- `target: BetaServiceAccountTarget`

  Identity that tokens minted via this rule act as. Currently always a `service_account` target.

  - `type: "service_account"`

  - `service_account_id: string`

    Tagged ID of the service account to mint tokens for.

  - `service_account_name: optional string or null`

    Service account's display name at read time. Ignored on writes.

- `applies_to_all_workspaces: optional boolean`

  When true, enable this rule for every workspace in the org (including workspaces created later).

- `attributes: optional map[string] or null`

  CEL expressions `{name: expr}` extracting named values from claims. Not yet supported; any non-empty value is rejected with 400.

- `description: optional string or null`

  Optional free-text description.

  maxLength: 2000

- `token_lifetime_seconds: optional number`

  Lifetime in seconds for access tokens minted via this rule (60-86400). Defaults to 3600 (1h). Minted tokens are capped at `max(60, min(this value, 2 × remaining assertion validity))` seconds.

  minimum: 60, maximum: 86400

- `workspace_id: optional string or null`

  Tagged ID of the workspace to enable this rule for. Required unless `applies_to_all_workspaces` is true. Additional workspaces can be added via the `/federation_rules/{federation_rule_id}/workspaces` sub-resource.
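
The cap on `token_lifetime_seconds` means a short-lived assertion yields a short-lived access token. This sketch evaluates the documented formula; the helper name `minted_lifetime` is hypothetical, and it assumes remaining validity is measured in whole seconds at exchange time.

```bash
# Hypothetical helper: max(60, min(configured, 2 * remaining)).
# Assumption: REMAINING is the assertion's remaining validity in whole seconds.
# Usage: minted_lifetime TOKEN_LIFETIME_SECONDS REMAINING
minted_lifetime() {
  lifetime=$1
  doubled=$(($2 * 2))
  # min(configured, 2 * remaining)
  if [ "$doubled" -lt "$lifetime" ]; then lifetime=$doubled; fi
  # Floor of 60 seconds.
  if [ "$lifetime" -lt 60 ]; then lifetime=60; fi
  echo "$lifetime"
}

minted_lifetime 3600 7200  # prints 3600 (configured value wins)
minted_lifetime 3600 300   # prints 600 (twice the remaining validity)
minted_lifetime 3600 20    # prints 60 (floor applies)
```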

#### Returns

- `BetaFederationRule object`

  Authorization rule binding an external OIDC identity to Anthropic.

  Evaluates the match conditions and mints an OAuth access token for the
  resolved target, scoped to a single workspace where the rule is enabled
  (chosen by the caller at exchange time when the rule is enabled for more
  than one). For rules enabled via `workspace_ids` or
  `applies_to_all_workspaces`, the target service account must be a member
  of that workspace (it is implicitly a member of the default workspace);
  rules carrying only the legacy `workspace_id` binding do not enforce
  this.

  - `type: "federation_rule"`

    default: federation_rule

  - `id: string`

    Tagged ID of the federation rule.

  - `applies_to_all_workspaces: boolean`

    When true, this rule is enabled for every workspace in the org (including ones created after the rule). `workspace_ids` is ignored at exchange time.

  - `archived_at: string or null`

    If set, this rule is archived and rejects token exchange.

    format: date-time

  - `archived_by_actor_id: string or null`

    Tagged ID (`user_`/`svac_`) of the actor that archived this rule.

  - `attributes: map[string] or null`

    CEL expressions extracting named values from claims. Not yet supported; always null.

  - `created_at: string`

    When this rule was created.

    format: date-time

  - `created_by_actor_id: string or null`

    Tagged ID (`user_`/`svac_`) of the actor that created this rule.

  - `description: string or null`

    Optional free-text description.

  - `issuer_id: string`

    Tagged ID of the issuer whose tokens this rule accepts.

  - `issuer_name: string or null`

    Issuer's display name at read time.

  - `match: BetaFederationRuleMatch`

    Conditions the verified JWT must satisfy for this rule to apply. All populated matcher fields must pass.

    - `audience: optional string or null`

      Exact match against the `aud` claim (any element, if `aud` is an array). When omitted, the JWT's `aud` must still equal Anthropic's expected audience for the issuer; setting this field overrides that default.

      maxLength: 1024

    - `claims: optional map[string] or null`

      Exact-match `{claim: value}` pairs against top-level claims. Only string-valued claims can be matched; use `condition` for non-string claims.

    - `condition: optional string or null`

      CEL expression over claims for logic the structural fields can't express. Must evaluate to a boolean and may reference only the `claims` variable; a constant-true expression (such as `true`) is rejected with 400.

      maxLength: 4096

    - `subject_prefix: optional string or null`

      Match the verified JWT `sub` claim. Exact match unless the value ends with `*`, in which case it is a prefix match. Example: `repo:my-org/my-repo:ref:refs/heads/main`.

      maxLength: 1024

  - `name: string`

    Admin-chosen slug identifier.

  - `oauth_scope: string`

    Space-separated OAuth scopes granted on the minted token.

  - `target: BetaServiceAccountTarget`

    What this rule targets. Check `type` before reading the other fields. Tokens minted via a rule whose target `type` is `service_account` act as that service account.

    - `type: "service_account"`

    - `service_account_id: string`

      Tagged ID of the service account to mint tokens for.

    - `service_account_name: optional string or null`

      Service account's display name at read time. Ignored on writes.

  - `token_lifetime_seconds: number`

    Lifetime in seconds of access tokens minted via this rule. Minted tokens are capped at `max(60, min(this value, 2 × remaining assertion validity))` seconds.

  - `updated_at: string`

    When this rule was last updated.

    format: date-time

  - `updated_by_actor_id: string or null`

    Tagged ID (`user_`/`svac_`) of the actor that last updated this rule.

  - `workspace_id: string or null`

    Legacy single-workspace binding. Prefer `workspace_ids` and the `/federation_rules/{federation_rule_id}/workspaces` sub-resource for managing workspace enablement.

  - `workspace_ids: array of string`

    Tagged IDs of the workspaces this rule is enabled for. May be empty for older rules that only carry the legacy `workspace_id` binding. Ignored at exchange time when `applies_to_all_workspaces` is true (the list may still be non-empty).
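
Despite its name, `match.subject_prefix` is an exact match unless it ends with `*`. The sketch below mirrors that rule so a value can be tried against a known `sub` claim; the helper name `subject_matches` is hypothetical, and it assumes comparison is case-sensitive and only a trailing `*` is special.

```bash
# Hypothetical helper: exit 0 if SUB satisfies SUBJECT_PREFIX.
# Assumption: case-sensitive, and only a trailing * acts as a wildcard.
# Usage: subject_matches SUBJECT_PREFIX SUB
subject_matches() {
  pattern=$1
  sub=$2
  case $pattern in
    *'*')
      prefix=${pattern%?}  # drop the trailing *
      case $sub in
        "$prefix"*) return 0 ;;
        *) return 1 ;;
      esac
      ;;
    *) [ "$sub" = "$pattern" ] ;;  # no trailing *: exact match
  esac
}

if subject_matches 'repo:my-org/my-repo:*' 'repo:my-org/my-repo:ref:refs/heads/main'; then
  echo "match"  # prints "match"
fi
```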

#### Errors

Any method can also return the general [HTTP errors](https://platform.claude.com/docs/en/api/errors?sdk=http).

Each code below is the value of `error.details.error_code` in the response body.

- `sandbox_egress_restricted` (HTTP status 403)

  The request came from a Claude sandbox with restricted network access, which is not allowed to make this request. Send it from outside the sandbox, or from a sandbox with unrestricted network access.

#### Example

```bash
curl https://api.anthropic.com/v1/organizations/federation_rules \
    -H 'Content-Type: application/json' \
    -H 'anthropic-version: 2026-10-21' \
    -H "Authorization: Bearer $ANTHROPIC_API_KEY" \
    -d '{
          "issuer_id": "fdis_01SDCCSbTxrXDpWc1phhtcfK",
          "match": {
            "claims": {
              "event_name": "push",
              "ref": "refs/heads/main",
              "repository_id": "123456789",
              "repository_owner_id": "987654321"
            }
          },
          "name": "prod-deploy-pipeline",
          "oauth_scope": "workspace:developer",
          "target": {
            "service_account_id": "svac_01SDCCSbTxrXDpWc1phhtcfK",
            "type": "service_account"
          },
          "workspace_id": "wrkspc_01AbCdEfGhJkLmNpQrStUvWx"
        }'
```

##### Response (200)

```json
{
  "id": "fdrl_01SDCCSbTxrXDpWc1phhtcfK",
  "applies_to_all_workspaces": true,
  "archived_at": "2019-12-27T18:11:19.117Z",
  "archived_by_actor_id": "archived_by_actor_id",
  "attributes": {
    "foo": "string"
  },
  "created_at": "2024-10-30T23:58:27.427722Z",
  "created_by_actor_id": "created_by_actor_id",
  "description": "description",
  "issuer_id": "issuer_id",
  "issuer_name": "issuer_name",
  "match": {
    "audience": "audience",
    "claims": {
      "foo": "string"
    },
    "condition": "condition",
    "subject_prefix": "subject_prefix"
  },
  "name": "prod-deploy-pipeline",
  "oauth_scope": "oauth_scope",
  "target": {
    "service_account_id": "svac_01SDCCSbTxrXDpWc1phhtcfK",
    "type": "service_account",
    "service_account_name": "service_account_name"
  },
  "token_lifetime_seconds": 0,
  "type": "federation_rule",
  "updated_at": "2024-10-30T23:58:27.427722Z",
  "updated_by_actor_id": "updated_by_actor_id",
  "workspace_id": "workspace_id",
  "workspace_ids": [
    "string"
  ]
}
```
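
A rule can also be enabled for every workspace, in which case `workspace_id` is not required. This minimal sketch pins a single branch with `subject_prefix` and shortens the token lifetime; the function name, the rule name `main-branch-inference`, the 900-second lifetime, and the `ANTHROPIC_OAUTH_TOKEN` variable (holding an `org:admin` OAuth access token) are hypothetical.

```bash
# Hypothetical helper: create a rule enabled for all workspaces.
# Assumes ANTHROPIC_OAUTH_TOKEN (placeholder name) holds an org:admin OAuth token.
# Usage: create_org_wide_rule ISSUER_ID SERVICE_ACCOUNT_ID
create_org_wide_rule() {
  # The rule name, subject, and lifetime are illustrative values.
  body=$(printf '{
    "issuer_id": "%s",
    "name": "main-branch-inference",
    "match": {"subject_prefix": "repo:my-org/my-repo:ref:refs/heads/main"},
    "oauth_scope": "workspace:inference",
    "target": {"type": "service_account", "service_account_id": "%s"},
    "applies_to_all_workspaces": true,
    "token_lifetime_seconds": 900
  }' "$1" "$2")

  curl -sS https://api.anthropic.com/v1/organizations/federation_rules \
    -H 'Content-Type: application/json' \
    -H 'anthropic-version: 2026-10-21' \
    -H "Authorization: Bearer $ANTHROPIC_OAUTH_TOKEN" \
    -d "$body"
}
```

Token exchange still requires the service account to be a member of the workspace selected at exchange time.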

### List Federation Rules

**GET** `/v1/organizations/federation_rules`

**Requires an OAuth access token with the `org:admin` scope**, from `ant auth login --scope org:admin` or a workload identity federation rule; Admin API keys are not accepted. See [Manage WIF with the Admin API](https://platform.claude.com/docs/en/manage-claude/wif-admin-api?sdk=http).

List federation rules in your organization.

Optionally filter by issuer with `issuer_id`. Archived rules are excluded
unless `include_archived=true`.

#### Query parameters

- `include_archived: optional boolean`

  Include archived rules. Defaults to false.

  default: false

- `issuer_id: optional string`

  Filter to rules referencing this federation issuer.

- `limit: optional number`

  Number of results per page.

  default: 20, minimum: 1, maximum: 100

- `page: optional string`

  Opaque cursor from a previous response's `next_page`.
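
To walk every page, pass each response's `next_page` back as `page`. This minimal sketch lists the IDs of live rules for one issuer; the function name is hypothetical, the `ANTHROPIC_AUTH_TOKEN` variable holds an `org:admin` OAuth access token, `jq` is assumed to be installed, and `next_page` is null on the last page.

```bash
# Hypothetical helper: print the ID of every live rule for an issuer.
# Assumes jq is installed and ANTHROPIC_AUTH_TOKEN is set.
# Usage: list_rule_ids ISSUER_ID
list_rule_ids() {
  issuer_id=$1
  page=''
  while :; do
    # Reuse the positional parameters to add the cursor only when present.
    if [ -n "$page" ]; then set -- --data-urlencode "page=$page"; else set --; fi

    # -G sends the URL-encoded data as query parameters on a GET request.
    body=$(curl -sS --fail -G https://api.anthropic.com/v1/organizations/federation_rules \
      --data-urlencode "issuer_id=$issuer_id" \
      --data-urlencode 'limit=100' \
      "$@" \
      -H 'anthropic-version: 2026-10-21' \
      -H "Authorization: Bearer $ANTHROPIC_AUTH_TOKEN") || return 1

    printf '%s\n' "$body" | jq -r '.data[].id'

    # next_page is null on the last page.
    page=$(printf '%s\n' "$body" | jq -r '.next_page // empty')
    [ -n "$page" ] || break
  done
}
```

The cursor is opaque, so it is URL-encoded and passed back unmodified.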

#### Headers

- `"anthropic-version": optional string`

  The version of the Claude API you want to use.

  Read more about versioning and our version history [here](https://platform.claude.com/docs/en/api/versioning?sdk=http).

- `"anthropic-beta": optional array of AnthropicBeta`

  Optional header to specify the beta version(s) you want to use.

  - `string`

  - `"computer-use-2024-10-22"`

  - `"computer-use-2025-01-24"`

  - `"output-128k-2025-02-19"`

  - `"mcp-client-2025-04-04"`

  - `"mcp-client-2025-11-20"`

  - `"dev-full-thinking-2025-05-14"`

  - `"interleaved-thinking-2025-05-14"`

  - `"code-execution-2025-05-22"`

  - `"context-1m-2025-08-07"`

  - `"context-management-2025-06-27"`

  - `"model-context-window-exceeded-2025-08-26"`

  - `"fast-mode-2026-02-01"`

  - `"output-300k-2026-03-24"`

  - `"user-profiles-2026-03-24"`

  - `"user-profiles-2026-08-18"`

  - `"user-profiles-2026-09-04"`

  - `"advisor-tool-2026-03-01"`

  - `"managed-agents-2026-04-01"`

  - `"dreaming-2026-04-21"`

  - `"thinking-token-count-2026-05-13"`

  - `"server-side-fallback-2026-06-01"`

  - `"server-side-fallback-2026-07-01"`

  - `"fallback-credit-2026-06-01"`

  - `"fallback-credit-2026-07-01"`

  - `"agent-memory-2026-07-22"`

  - `"mid-conversation-tool-changes-2026-07-01"`

  - `"compact-2026-01-12"`

  - `"computer-use-2025-11-24"`

  - `"mcp-tunnels-2026-06-22"`

  - `"structured-outputs-2025-11-13"`

  - `"task-budgets-2026-03-13"`

  - `"thinking-display-updates-2026-08-18"`

  - `"mid-conversation-output-config-2026-07-01"`

  - `"thinking-binding-controls-2026-08-01"`

  - `"mid-conversation-system-clear-at-2026-08-21"`

  - `"compact-2026-09-04"`

  - `"inline-tools-2026-09-15"`

  - `"mcp-client-2026-09-15"`

  - `"ce-plugins-2026-09-01"`

  - `"spend-limit-reads-2026-09-26"`

  - `"telemetry-destinations-2026-08-11"`

  - `"webhooks-2026-10-07"`

  - `"admin-user-sign-out-2026-10-08"`

  - `"message-threads-2026-08-12"`

  - `"analytics-usage-cost-2026-08-24"`

  - `"experimental-claude-tag-2026-10-21"`

  - `"admin-ip-allowlist-2026-10-22"`

  - `"ce-claude-code-managed-settings-2026-10-06"`

  - `"ce-connectors-2026-09-16"`

  - `"ce-project-tags-2026-10-09"`

  - `"efs-2026-10-01"`

  - `"google-managed-data-controls-2026-09-01"`

  - `"mcp-client-2026-11-21"`

  - `"platform-efs-attestation-2026-11-05"`

  - `"resumption-2026-10-08"`

  - `"thinking-display-titles-2026-12-01"`

  - `"user-profiles-billing-2026-10-01"`

#### Returns

- `data: array of BetaFederationRule`

  - `type: "federation_rule"`

    default: federation_rule

  - `id: string`

    Tagged ID of the federation rule.

  - `applies_to_all_workspaces: boolean`

    When true, this rule is enabled for every workspace in the organization (including ones created after the rule), and `workspace_ids` is ignored at exchange time.

  - `archived_at: string or null`

    If set, this rule is archived and rejects token exchange.

    format: date-time

  - `archived_by_actor_id: string or null`

    Tagged ID (`user_`/`svac_`) of the actor that archived this rule.

  - `attributes: map[string] or null`

    CEL expressions extracting named values from claims. Not yet supported; always null.

  - `created_at: string`

    When this rule was created.

    format: date-time

  - `created_by_actor_id: string or null`

    Tagged ID (`user_`/`svac_`) of the actor that created this rule.

  - `description: string or null`

    Optional free-text description.

  - `issuer_id: string`

    Tagged ID of the issuer whose tokens this rule accepts.

  - `issuer_name: string or null`

    Issuer's display name at read time.

  - `match: BetaFederationRuleMatch`

    Conditions the verified JWT must satisfy for this rule to apply. All populated matcher fields must pass.

    - `audience: optional string or null`

      Exact match against the `aud` claim (any element, if `aud` is an array). When this field is omitted, the JWT's `aud` must still equal Anthropic's expected audience for the issuer; setting it overrides that default.

      maxLength: 1024

    - `claims: optional map[string] or null`

      Exact-match `{claim: value}` pairs against top-level claims. Only string-valued claims can be matched; use `condition` for non-string claims.

    - `condition: optional string or null`

      CEL expression over claims for logic the structural fields can't express. Must evaluate to a boolean and may reference only the `claims` variable; a constant-true expression (such as `true`) is rejected with 400.

      maxLength: 4096

    - `subject_prefix: optional string or null`

      Matches the verified JWT's `sub` claim. The match is exact unless the value ends with `*`, in which case the text before the `*` is matched as a prefix. Example (exact match): `repo:my-org/my-repo:ref:refs/heads/main`.

      maxLength: 1024

  - `name: string`

    Admin-chosen slug identifier.

  - `oauth_scope: string`

    Space-separated OAuth scopes granted on the minted token.

  - `target: BetaServiceAccountTarget`

    What this rule targets. Check `type` before reading the other fields. Tokens minted via a rule whose target `type` is `service_account` act as that service account.

    - `type: "service_account"`

    - `service_account_id: string`

      Tagged ID of the service account to mint tokens for.

    - `service_account_name: optional string or null`

      Service account's display name at read time. Ignored on writes.

  - `token_lifetime_seconds: number`

    Lifetime in seconds of access tokens minted via this rule. Minted tokens are capped at `max(60, min(this value, 2 × remaining assertion validity))` seconds.

  - `updated_at: string`

    When this rule was last updated.

    format: date-time

  - `updated_by_actor_id: string or null`

    Tagged ID (`user_`/`svac_`) of the actor that last updated this rule.

  - `workspace_id: string or null`

    Legacy single-workspace binding. Prefer `workspace_ids` and the `/federation_rules/{federation_rule_id}/workspaces` sub-resource for managing workspace enablement.

  - `workspace_ids: array of string`

    Tagged IDs of the workspaces this rule is enabled for. May be empty for older rules that only carry the legacy `workspace_id` binding. Ignored at exchange time when `applies_to_all_workspaces` is true (the list may still be non-empty).

- `next_page: string or null`

  Opaque cursor for the next page, or null if there are no more results.
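
The cap on `token_lifetime_seconds` means a short-lived assertion can yield a token that expires well before the configured lifetime. A minimal sketch of that arithmetic, assuming both inputs are whole seconds; `lifetime_cap` is a hypothetical helper and the sample values are illustrative.

```bash
# Hypothetical helper: max(60, min(configured, 2 * remaining)), all in whole seconds.
lifetime_cap() {
  local configured="$1" remaining="$2"
  local cap=$(( 2 * remaining ))
  # min(configured, 2 * remaining)
  if [ "$configured" -lt "$cap" ]; then cap="$configured"; fi
  # The result never drops below 60 seconds.
  if [ "$cap" -lt 60 ]; then cap=60; fi
  echo "$cap"
}

lifetime_cap 3600 7200  # prints 3600 (the configured lifetime is the limit)
lifetime_cap 3600 300   # prints 600 (twice the remaining validity is the limit)
lifetime_cap 3600 10    # prints 60 (the floor applies)
```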

#### Example

```bash
curl https://api.anthropic.com/v1/organizations/federation_rules \
    -H 'anthropic-version: 2026-10-21' \
    -H "Authorization: Bearer $ANTHROPIC_API_KEY"
```

##### Response (200)

```json
{
  "data": [
    {
      "id": "fdrl_01SDCCSbTxrXDpWc1phhtcfK",
      "applies_to_all_workspaces": true,
      "archived_at": "2019-12-27T18:11:19.117Z",
      "archived_by_actor_id": "archived_by_actor_id",
      "attributes": {
        "foo": "string"
      },
      "created_at": "2024-10-30T23:58:27.427722Z",
      "created_by_actor_id": "created_by_actor_id",
      "description": "description",
      "issuer_id": "issuer_id",
      "issuer_name": "issuer_name",
      "match": {
        "audience": "audience",
        "claims": {
          "foo": "string"
        },
        "condition": "condition",
        "subject_prefix": "subject_prefix"
      },
      "name": "prod-deploy-pipeline",
      "oauth_scope": "oauth_scope",
      "target": {
        "service_account_id": "svac_01SDCCSbTxrXDpWc1phhtcfK",
        "type": "service_account",
        "service_account_name": "service_account_name"
      },
      "token_lifetime_seconds": 0,
      "type": "federation_rule",
      "updated_at": "2024-10-30T23:58:27.427722Z",
      "updated_by_actor_id": "updated_by_actor_id",
      "workspace_id": "workspace_id",
      "workspace_ids": [
        "string"
      ]
    }
  ],
  "next_page": "next_page"
}
```

### Get Federation Rule

**GET** `/v1/organizations/federation_rules/{federation_rule_id}`

**Requires an OAuth access token with the `org:admin` scope**, from `ant auth login --scope org:admin` or a workload identity federation rule; Admin API keys are not accepted. See [Manage WIF with the Admin API](https://platform.claude.com/docs/en/manage-claude/wif-admin-api?sdk=http).

Retrieve a federation rule by its ID (`fdrl_...`).

#### Path parameters

- `federation_rule_id: string`

  ID of the federation rule.

#### Headers

- `"anthropic-version": optional string`

  The version of the Claude API you want to use.

  Read more about versioning and our version history in the [versioning documentation](https://platform.claude.com/docs/en/api/versioning?sdk=http).

- `"anthropic-beta": optional array of AnthropicBeta`

  Optional header to specify the beta version(s) you want to use.

  - `string`

  - `"computer-use-2024-10-22"`

  - `"computer-use-2025-01-24"`

  - `"output-128k-2025-02-19"`

  - `"mcp-client-2025-04-04"`

  - `"mcp-client-2025-11-20"`

  - `"dev-full-thinking-2025-05-14"`

  - `"interleaved-thinking-2025-05-14"`

  - `"code-execution-2025-05-22"`

  - `"context-1m-2025-08-07"`

  - `"context-management-2025-06-27"`

  - `"model-context-window-exceeded-2025-08-26"`

  - `"fast-mode-2026-02-01"`

  - `"output-300k-2026-03-24"`

  - `"user-profiles-2026-03-24"`

  - `"user-profiles-2026-08-18"`

  - `"user-profiles-2026-09-04"`

  - `"advisor-tool-2026-03-01"`

  - `"managed-agents-2026-04-01"`

  - `"dreaming-2026-04-21"`

  - `"thinking-token-count-2026-05-13"`

  - `"server-side-fallback-2026-06-01"`

  - `"server-side-fallback-2026-07-01"`

  - `"fallback-credit-2026-06-01"`

  - `"fallback-credit-2026-07-01"`

  - `"agent-memory-2026-07-22"`

  - `"mid-conversation-tool-changes-2026-07-01"`

  - `"compact-2026-01-12"`

  - `"computer-use-2025-11-24"`

  - `"mcp-tunnels-2026-06-22"`

  - `"structured-outputs-2025-11-13"`

  - `"task-budgets-2026-03-13"`

  - `"thinking-display-updates-2026-08-18"`

  - `"mid-conversation-output-config-2026-07-01"`

  - `"thinking-binding-controls-2026-08-01"`

  - `"mid-conversation-system-clear-at-2026-08-21"`

  - `"compact-2026-09-04"`

  - `"inline-tools-2026-09-15"`

  - `"mcp-client-2026-09-15"`

  - `"ce-plugins-2026-09-01"`

  - `"spend-limit-reads-2026-09-26"`

  - `"telemetry-destinations-2026-08-11"`

  - `"webhooks-2026-10-07"`

  - `"admin-user-sign-out-2026-10-08"`

  - `"message-threads-2026-08-12"`

  - `"analytics-usage-cost-2026-08-24"`

  - `"experimental-claude-tag-2026-10-21"`

  - `"admin-ip-allowlist-2026-10-22"`

  - `"ce-claude-code-managed-settings-2026-10-06"`

  - `"ce-connectors-2026-09-16"`

  - `"ce-project-tags-2026-10-09"`

  - `"efs-2026-10-01"`

  - `"google-managed-data-controls-2026-09-01"`

  - `"mcp-client-2026-11-21"`

  - `"platform-efs-attestation-2026-11-05"`

  - `"resumption-2026-10-08"`

  - `"thinking-display-titles-2026-12-01"`

  - `"user-profiles-billing-2026-10-01"`

#### Returns

- `BetaFederationRule object`

  Authorization rule binding an external OIDC identity to Anthropic.

  At exchange time, the rule's match conditions are evaluated and, if they
  pass, an OAuth access token is minted for the resolved target. The token
  is scoped to a single workspace where the rule is enabled; if the rule is
  enabled for more than one, the caller chooses the workspace. For rules
  enabled via `workspace_ids` or `applies_to_all_workspaces`, the target
  service account must be a member of that workspace (it is implicitly a
  member of the default workspace). Rules carrying only the legacy
  `workspace_id` binding do not enforce this membership check.

  - `type: "federation_rule"`

    default: federation_rule

  - `id: string`

    Tagged ID of the federation rule.

  - `applies_to_all_workspaces: boolean`

    When true, this rule is enabled for every workspace in the organization (including ones created after the rule), and `workspace_ids` is ignored at exchange time.

  - `archived_at: string or null`

    If set, this rule is archived and rejects token exchange.

    format: date-time

  - `archived_by_actor_id: string or null`

    Tagged ID (`user_`/`svac_`) of the actor that archived this rule.

  - `attributes: map[string] or null`

    CEL expressions extracting named values from claims. Not yet supported; always null.

  - `created_at: string`

    When this rule was created.

    format: date-time

  - `created_by_actor_id: string or null`

    Tagged ID (`user_`/`svac_`) of the actor that created this rule.

  - `description: string or null`

    Optional free-text description.

  - `issuer_id: string`

    Tagged ID of the issuer whose tokens this rule accepts.

  - `issuer_name: string or null`

    Issuer's display name at read time.

  - `match: BetaFederationRuleMatch`

    Conditions the verified JWT must satisfy for this rule to apply. All populated matcher fields must pass.

    - `audience: optional string or null`

      Exact match against the `aud` claim (any element, if `aud` is an array). When this field is omitted, the JWT's `aud` must still equal Anthropic's expected audience for the issuer; setting it overrides that default.

      maxLength: 1024

    - `claims: optional map[string] or null`

      Exact-match `{claim: value}` pairs against top-level claims. Only string-valued claims can be matched; use `condition` for non-string claims.

    - `condition: optional string or null`

      CEL expression over claims for logic the structural fields can't express. Must evaluate to a boolean and may reference only the `claims` variable; a constant-true expression (such as `true`) is rejected with 400.

      maxLength: 4096

    - `subject_prefix: optional string or null`

      Matches the verified JWT's `sub` claim. The match is exact unless the value ends with `*`, in which case the text before the `*` is matched as a prefix. Example (exact match): `repo:my-org/my-repo:ref:refs/heads/main`.

      maxLength: 1024

  - `name: string`

    Admin-chosen slug identifier.

  - `oauth_scope: string`

    Space-separated OAuth scopes granted on the minted token.

  - `target: BetaServiceAccountTarget`

    What this rule targets. Check `type` before reading the other fields. Tokens minted via a rule whose target `type` is `service_account` act as that service account.

    - `type: "service_account"`

    - `service_account_id: string`

      Tagged ID of the service account to mint tokens for.

    - `service_account_name: optional string or null`

      Service account's display name at read time. Ignored on writes.

  - `token_lifetime_seconds: number`

    Lifetime in seconds of access tokens minted via this rule. Minted tokens are capped at `max(60, min(this value, 2 × remaining assertion validity))` seconds.

  - `updated_at: string`

    When this rule was last updated.

    format: date-time

  - `updated_by_actor_id: string or null`

    Tagged ID (`user_`/`svac_`) of the actor that last updated this rule.

  - `workspace_id: string or null`

    Legacy single-workspace binding. Prefer `workspace_ids` and the `/federation_rules/{federation_rule_id}/workspaces` sub-resource for managing workspace enablement.

  - `workspace_ids: array of string`

    Tagged IDs of the workspaces this rule is enabled for. May be empty for older rules that only carry the legacy `workspace_id` binding. Ignored at exchange time when `applies_to_all_workspaces` is true (the list may still be non-empty).
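
Despite its name, `match.subject_prefix` is an exact match unless it ends with `*`. A minimal sketch of that rule for checking a stored value against a sample `sub` claim; `subject_matches` is a hypothetical helper, not the server's implementation.

```bash
# Hypothetical helper: succeeds when the sub claim satisfies subject_prefix.
# Exact match unless the value ends with *, in which case it is a prefix match.
subject_matches() {
  local pattern="$1" sub="$2"
  case "$pattern" in
    *'*')
      # Drop the trailing * and compare the rest as a literal prefix.
      case "$sub" in
        "${pattern%?}"*) return 0 ;;
        *) return 1 ;;
      esac
      ;;
    *)
      [ "$sub" = "$pattern" ]
      ;;
  esac
}

sub='repo:my-org/my-repo:ref:refs/heads/main'
subject_matches 'repo:my-org/*' "$sub" && echo match || echo 'no match'        # prints match
subject_matches 'repo:my-org/my-repo' "$sub" && echo match || echo 'no match'  # prints no match
```

End a prefix at a delimiter: under these semantics `repo:my-org*` also matches `repo:my-org-other/app`, while `repo:my-org/*` does not.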

#### Example

```bash
curl https://api.anthropic.com/v1/organizations/federation_rules/$FEDERATION_RULE_ID \
    -H 'anthropic-version: 2026-10-21' \
    -H "Authorization: Bearer $ANTHROPIC_API_KEY"
```

##### Response (200)

```json
{
  "id": "fdrl_01SDCCSbTxrXDpWc1phhtcfK",
  "applies_to_all_workspaces": true,
  "archived_at": "2019-12-27T18:11:19.117Z",
  "archived_by_actor_id": "archived_by_actor_id",
  "attributes": {
    "foo": "string"
  },
  "created_at": "2024-10-30T23:58:27.427722Z",
  "created_by_actor_id": "created_by_actor_id",
  "description": "description",
  "issuer_id": "issuer_id",
  "issuer_name": "issuer_name",
  "match": {
    "audience": "audience",
    "claims": {
      "foo": "string"
    },
    "condition": "condition",
    "subject_prefix": "subject_prefix"
  },
  "name": "prod-deploy-pipeline",
  "oauth_scope": "oauth_scope",
  "target": {
    "service_account_id": "svac_01SDCCSbTxrXDpWc1phhtcfK",
    "type": "service_account",
    "service_account_name": "service_account_name"
  },
  "token_lifetime_seconds": 0,
  "type": "federation_rule",
  "updated_at": "2024-10-30T23:58:27.427722Z",
  "updated_by_actor_id": "updated_by_actor_id",
  "workspace_id": "workspace_id",
  "workspace_ids": [
    "string"
  ]
}
```

### Update Federation Rule

**POST** `/v1/organizations/federation_rules/{federation_rule_id}`

**Requires an OAuth access token with the `org:admin` scope**, from `ant auth login --scope org:admin` or a workload identity federation rule; Admin API keys are not accepted. See [Manage WIF with the Admin API](https://platform.claude.com/docs/en/manage-claude/wif-admin-api?sdk=http).

Partially update a federation rule.

`issuer_id` is immutable. When set, `match` and `target` are replaced as
whole objects. Referenced service accounts and workspaces must exist in
your organization; invalid references are rejected with a 400 error.
Updating an archived rule also returns 400; create a new rule instead.

Rules on well-known shared issuers (GitHub Actions, GitLab, Buildkite,
Terraform Cloud, Google) must constrain tenant identity via an
identity-bearing claim, a tenant-pinning subject prefix (such as
`repo:YOUR_ORG/...`), or a CEL condition referencing one of those
identity claims (e.g. `claims.repository_owner`). On these issuers the
requirement is re-checked on every update: if a rule's stored `match`
does not yet constrain tenant identity, any update (even a rename or
description change) must supply a conforming `match` in the same request.

With an OAuth token, you can manage rules whose `oauth_scope` is
`workspace:developer` or `workspace:inference`. For other scopes, you may
need a Console session. See
[Permissions and
constraints](https://platform.claude.com/docs/en/manage-claude/wif-admin-api?sdk=http#permissions-and-constraints).
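
For example, renaming a GitHub Actions rule whose stored `match` is not yet tenant-constrained requires sending a conforming `match` alongside the new name. A minimal sketch, assuming `ANTHROPIC_AUTH_TOKEN` (a placeholder variable name) holds an `org:admin` OAuth access token and that `repo:<org>/*` qualifies as a tenant-pinning prefix; `rename_github_rule` is a hypothetical helper.

```bash
# Assumption: ANTHROPIC_AUTH_TOKEN holds an OAuth access token with the org:admin scope.
# rename_github_rule is a hypothetical helper: rule ID, new slug, GitHub organization.
rename_github_rule() {
  local rule_id="$1" new_name="$2" org="$3" body
  # Values are interpolated without JSON escaping, so pass plain slugs only.
  body=$(printf '{"name": "%s", "match": {"subject_prefix": "repo:%s/*"}}' "$new_name" "$org")
  # -d makes curl send a POST request.
  curl -sS "https://api.anthropic.com/v1/organizations/federation_rules/$rule_id" \
    -H 'Content-Type: application/json' \
    -H 'anthropic-version: 2026-10-21' \
    -H "Authorization: Bearer $ANTHROPIC_AUTH_TOKEN" \
    -d "$body"
}
```

Call it as `rename_github_rule "$FEDERATION_RULE_ID" prod-deploy my-org`. Because `match` is replaced whole, resend any `audience`, `claims`, or `condition` the rule should keep, and narrow the prefix if not every repository in the organization should match.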

#### Path parameters

- `federation_rule_id: string`

  ID of the federation rule to update.

#### Headers

- `"anthropic-version": optional string`

  The version of the Claude API you want to use.

  Read more about versioning and our version history in the [versioning documentation](https://platform.claude.com/docs/en/api/versioning?sdk=http).

- `"anthropic-beta": optional array of AnthropicBeta`

  Optional header to specify the beta version(s) you want to use.

  - `string`

  - `"computer-use-2024-10-22"`

  - `"computer-use-2025-01-24"`

  - `"output-128k-2025-02-19"`

  - `"mcp-client-2025-04-04"`

  - `"mcp-client-2025-11-20"`

  - `"dev-full-thinking-2025-05-14"`

  - `"interleaved-thinking-2025-05-14"`

  - `"code-execution-2025-05-22"`

  - `"context-1m-2025-08-07"`

  - `"context-management-2025-06-27"`

  - `"model-context-window-exceeded-2025-08-26"`

  - `"fast-mode-2026-02-01"`

  - `"output-300k-2026-03-24"`

  - `"user-profiles-2026-03-24"`

  - `"user-profiles-2026-08-18"`

  - `"user-profiles-2026-09-04"`

  - `"advisor-tool-2026-03-01"`

  - `"managed-agents-2026-04-01"`

  - `"dreaming-2026-04-21"`

  - `"thinking-token-count-2026-05-13"`

  - `"server-side-fallback-2026-06-01"`

  - `"server-side-fallback-2026-07-01"`

  - `"fallback-credit-2026-06-01"`

  - `"fallback-credit-2026-07-01"`

  - `"agent-memory-2026-07-22"`

  - `"mid-conversation-tool-changes-2026-07-01"`

  - `"compact-2026-01-12"`

  - `"computer-use-2025-11-24"`

  - `"mcp-tunnels-2026-06-22"`

  - `"structured-outputs-2025-11-13"`

  - `"task-budgets-2026-03-13"`

  - `"thinking-display-updates-2026-08-18"`

  - `"mid-conversation-output-config-2026-07-01"`

  - `"thinking-binding-controls-2026-08-01"`

  - `"mid-conversation-system-clear-at-2026-08-21"`

  - `"compact-2026-09-04"`

  - `"inline-tools-2026-09-15"`

  - `"mcp-client-2026-09-15"`

  - `"ce-plugins-2026-09-01"`

  - `"spend-limit-reads-2026-09-26"`

  - `"telemetry-destinations-2026-08-11"`

  - `"webhooks-2026-10-07"`

  - `"admin-user-sign-out-2026-10-08"`

  - `"message-threads-2026-08-12"`

  - `"analytics-usage-cost-2026-08-24"`

  - `"experimental-claude-tag-2026-10-21"`

  - `"admin-ip-allowlist-2026-10-22"`

  - `"ce-claude-code-managed-settings-2026-10-06"`

  - `"ce-connectors-2026-09-16"`

  - `"ce-project-tags-2026-10-09"`

  - `"efs-2026-10-01"`

  - `"google-managed-data-controls-2026-09-01"`

  - `"mcp-client-2026-11-21"`

  - `"platform-efs-attestation-2026-11-05"`

  - `"resumption-2026-10-08"`

  - `"thinking-display-titles-2026-12-01"`

  - `"user-profiles-billing-2026-10-01"`

#### Body parameters

- `applies_to_all_workspaces: optional boolean or null`

  When true, enables this rule for every workspace in the organization (including workspaces created later). Setting `false` is rejected with 400 if no workspace would remain enabled; a rule with only a legacy `workspace_id` binding continues to mint tokens.

- `attributes: optional map[string] or null`

  Replaces the `{name: expr}` CEL expressions that extract named values from claims. Send `null` to clear them. Not yet supported; any non-empty value is rejected with 400.

- `description: optional string or null`

  Replaces the description. Omit to leave unchanged; send `null` to clear (the field is stored as an empty string).

  maxLength: 2000

- `match: optional BetaFederationRuleMatch or null`

  Replaces the entire match object. All populated matcher fields must pass.

  - `audience: optional string or null`

    Exact match against the `aud` claim (any element, if `aud` is an array). When this field is omitted, the JWT's `aud` must still equal Anthropic's expected audience for the issuer; setting it overrides that default.

    maxLength: 1024

  - `claims: optional map[string] or null`

    Exact-match `{claim: value}` pairs against top-level claims. Only string-valued claims can be matched; use `condition` for non-string claims.

  - `condition: optional string or null`

    CEL expression over claims for logic the structural fields can't express. Must evaluate to a boolean and may reference only the `claims` variable; a constant-true expression (such as `true`) is rejected with 400.

    maxLength: 4096

  - `subject_prefix: optional string or null`

    Matches the verified JWT's `sub` claim. The match is exact unless the value ends with `*`, in which case the text before the `*` is matched as a prefix. Example (exact match): `repo:my-org/my-repo:ref:refs/heads/main`.

    maxLength: 1024

- `name: optional string or null`

  Replaces the slug identifier (lowercase, digits, hyphens). Unique within the organization; a duplicate name returns 409.

  minLength: 1, maxLength: 255

- `oauth_scope: optional string or null`

  Replaces the space-separated OAuth scopes granted on minted tokens. With an OAuth token, you can set `workspace:developer` or `workspace:inference`. To set other scopes, such as `org:admin`, you may need a Console session. See [Permissions and constraints](https://platform.claude.com/docs/en/manage-claude/wif-admin-api?sdk=http#permissions-and-constraints).

  minLength: 1

- `target: optional BetaServiceAccountTarget or null`

  Replaces the entire target object. Currently always a `service_account` target.

  - `type: "service_account"`

  - `service_account_id: string`

    Tagged ID of the service account to mint tokens for.

  - `service_account_name: optional string or null`

    Service account's display name at read time. Ignored on writes.

- `token_lifetime_seconds: optional number or null`

  Replaces the lifetime in seconds for access tokens minted via this rule (60-86400). Minted tokens are capped at `max(60, min(this value, 2 × remaining assertion validity))` seconds.

  minimum: 60, maximum: 86400

- `workspace_id: optional string or null`

  Replaces the existing single workspace enablement (the previous one is removed). Rejected with 400 if the rule is enabled for more than one workspace; use the `/federation_rules/{federation_rule_id}/workspaces` sub-resource instead.
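
The body parameters above can be combined in one partial update. A minimal sketch that clears the description, sets a new lifetime, and replaces `match` with a CEL condition; `build_update_body` is a hypothetical helper, and both the `ref` claim and the availability of CEL's `startsWith` function are assumptions to confirm for your issuer.

```bash
# Hypothetical helper: prints a JSON body for a partial update.
# Assumptions: the JWT carries a string `ref` claim and CEL's startsWith is available.
build_update_body() {
  local lifetime="$1" org="$2"
  # Reject values outside the documented 60-86400 range before calling the API.
  if [ "$lifetime" -lt 60 ] || [ "$lifetime" -gt 86400 ]; then
    echo 'token_lifetime_seconds must be between 60 and 86400' >&2
    return 1
  fi
  # null clears the description; org is not escaped, so pass a plain slug.
  cat <<EOF
{
  "description": null,
  "token_lifetime_seconds": $lifetime,
  "match": {
    "condition": "claims.repository_owner == '$org' && claims.ref.startsWith('refs/tags/')"
  }
}
EOF
}

build_update_body 900 my-org
```

Pass the result to curl with `-d "$(build_update_body 900 my-org)"`. Single-quoted CEL strings avoid escaping double quotes inside the JSON value.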

#### Returns

- `BetaFederationRule object`

  Authorization rule binding an external OIDC identity to Anthropic.

  At exchange time, the rule's match conditions are evaluated and, if they
  pass, an OAuth access token is minted for the resolved target. The token
  is scoped to a single workspace where the rule is enabled; if the rule is
  enabled for more than one, the caller chooses the workspace. For rules
  enabled via `workspace_ids` or `applies_to_all_workspaces`, the target
  service account must be a member of that workspace (it is implicitly a
  member of the default workspace). Rules carrying only the legacy
  `workspace_id` binding do not enforce this membership check.

  - `type: "federation_rule"`

    default: federation_rule

  - `id: string`

    Tagged ID of the federation rule.

  - `applies_to_all_workspaces: boolean`

    When true, this rule is enabled for every workspace in the organization (including ones created after the rule), and `workspace_ids` is ignored at exchange time.

  - `archived_at: string or null`

    If set, this rule is archived and rejects token exchange.

    format: date-time

  - `archived_by_actor_id: string or null`

    Tagged ID (`user_`/`svac_`) of the actor that archived this rule.

  - `attributes: map[string] or null`

    CEL expressions extracting named values from claims. Not yet supported; always null.

  - `created_at: string`

    When this rule was created.

    format: date-time

  - `created_by_actor_id: string or null`

    Tagged ID (`user_`/`svac_`) of the actor that created this rule.

  - `description: string or null`

    Optional free-text description.

  - `issuer_id: string`

    Tagged ID of the issuer whose tokens this rule accepts.

  - `issuer_name: string or null`

    Issuer's display name at read time.

  - `match: BetaFederationRuleMatch`

    Conditions the verified JWT must satisfy for this rule to apply. All populated matcher fields must pass.

    - `audience: optional string or null`

      Exact match against the `aud` claim (any element, if `aud` is an array). When this field is omitted, the JWT's `aud` must still equal Anthropic's expected audience for the issuer; setting it overrides that default.

      maxLength: 1024

    - `claims: optional map[string] or null`

      Exact-match `{claim: value}` pairs against top-level claims. Only string-valued claims can be matched; use `condition` for non-string claims.

    - `condition: optional string or null`

      CEL expression over claims for logic the structural fields can't express. Must evaluate to a boolean and may reference only the `claims` variable; a constant-true expression (such as `true`) is rejected with 400.

      maxLength: 4096

    - `subject_prefix: optional string or null`

      Matches the verified JWT's `sub` claim. The match is exact unless the value ends with `*`, in which case the text before the `*` is matched as a prefix. Example (exact match): `repo:my-org/my-repo:ref:refs/heads/main`.

      maxLength: 1024

  - `name: string`

    Admin-chosen slug identifier.

  - `oauth_scope: string`

    Space-separated OAuth scopes granted on the minted token.

  - `target: BetaServiceAccountTarget`

    What this rule targets. Check `type` before reading the other fields. Tokens minted via a rule whose target `type` is `service_account` act as that service account.

    - `type: "service_account"`

    - `service_account_id: string`

      Tagged ID of the service account to mint tokens for.

    - `service_account_name: optional string or null`

      Service account's display name at read time. Ignored on writes.

  - `token_lifetime_seconds: number`

    Lifetime in seconds of access tokens minted via this rule. Minted tokens are capped at `max(60, min(this value, 2 × remaining assertion validity))` seconds.

  - `updated_at: string`

    When this rule was last updated.

    format: date-time

  - `updated_by_actor_id: string or null`

    Tagged ID (`user_`/`svac_`) of the actor that last updated this rule.

  - `workspace_id: string or null`

    Legacy single-workspace binding. Prefer `workspace_ids` and the `/federation_rules/{federation_rule_id}/workspaces` sub-resource for managing workspace enablement.

  - `workspace_ids: array of string`

    Tagged IDs of the workspaces this rule is enabled for. May be empty for older rules that only carry the legacy `workspace_id` binding. Ignored at exchange time when `applies_to_all_workspaces` is true (the list may still be non-empty).
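
Three fields together determine where a rule is enabled: `applies_to_all_workspaces`, `workspace_ids`, and the legacy `workspace_id`. A minimal sketch of one way to read them; `rule_enabled_for` and the workspace IDs are hypothetical, and the sketch ignores archival and service account membership.

```bash
# Hypothetical helper. Arguments: workspace, applies_to_all_workspaces,
# legacy workspace_id (empty string if null), then each entry of workspace_ids.
rule_enabled_for() {
  local workspace="$1" applies_all="$2" legacy="$3" id
  shift 3
  # workspace_ids is ignored when the rule applies to all workspaces.
  if [ "$applies_all" = true ]; then return 0; fi
  for id in "$@"; do
    if [ "$id" = "$workspace" ]; then return 0; fi
  done
  # workspace_ids may be empty for older rules that only carry the legacy binding.
  [ -n "$legacy" ] && [ "$legacy" = "$workspace" ]
}

rule_enabled_for ws_c true '' ws_a ws_b && echo yes || echo no   # prints yes
rule_enabled_for ws_c false '' ws_a ws_b && echo yes || echo no  # prints no
rule_enabled_for ws_c false ws_c && echo yes || echo no          # prints yes
```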

#### Errors

Any method can also return the general [HTTP errors](https://platform.claude.com/docs/en/api/errors?sdk=http).

Each code below is the value of `error.details.error_code` in the response body.

- `sandbox_egress_restricted` (HTTP status 403)

  The request came from a Claude sandbox with restricted network access, which is not allowed to make this request. Send it from outside the sandbox, or from a sandbox with unrestricted network access.
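
A 403 status alone does not identify the cause, so a script can branch on `error.details.error_code` instead. A minimal sketch, assuming the body contains a single `error_code` string; `describe_failure` is a hypothetical helper, the sample body is trimmed to the documented path, and `sed` stands in for a real JSON parser.

```bash
# Hypothetical helper: maps an HTTP status and response body to a short hint.
describe_failure() {
  local http_status="$1" body="$2" code
  # Assumption: error_code appears once in the body, as a JSON string.
  code=$(printf '%s\n' "$body" | sed -n 's/.*"error_code": *"\([^"]*\)".*/\1/p')
  case "$code" in
    sandbox_egress_restricted) echo 'retry from outside the restricted sandbox' ;;
    '') echo "HTTP $http_status with no error_code" ;;
    *) echo "HTTP $http_status: $code" ;;
  esac
}

# prints: retry from outside the restricted sandbox
describe_failure 403 '{"error": {"details": {"error_code": "sandbox_egress_restricted"}}}'
```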

#### Example

```bash
curl https://api.anthropic.com/v1/organizations/federation_rules/$FEDERATION_RULE_ID \
    -H 'Content-Type: application/json' \
    -H 'anthropic-version: 2026-10-21' \
    -H "Authorization: Bearer $ANTHROPIC_API_KEY" \
    -d '{}'
```

##### Response (200)

```json
{
  "id": "fdrl_01SDCCSbTxrXDpWc1phhtcfK",
  "applies_to_all_workspaces": true,
  "archived_at": "2019-12-27T18:11:19.117Z",
  "archived_by_actor_id": "archived_by_actor_id",
  "attributes": {
    "foo": "string"
  },
  "created_at": "2024-10-30T23:58:27.427722Z",
  "created_by_actor_id": "created_by_actor_id",
  "description": "description",
  "issuer_id": "issuer_id",
  "issuer_name": "issuer_name",
  "match": {
    "audience": "audience",
    "claims": {
      "foo": "string"
    },
    "condition": "condition",
    "subject_prefix": "subject_prefix"
  },
  "name": "prod-deploy-pipeline",
  "oauth_scope": "oauth_scope",
  "target": {
    "service_account_id": "svac_01SDCCSbTxrXDpWc1phhtcfK",
    "type": "service_account",
    "service_account_name": "service_account_name"
  },
  "token_lifetime_seconds": 0,
  "type": "federation_rule",
  "updated_at": "2024-10-30T23:58:27.427722Z",
  "updated_by_actor_id": "updated_by_actor_id",
  "workspace_id": "workspace_id",
  "workspace_ids": [
    "string"
  ]
}
```

### Archive Federation Rule

**POST** `/v1/organizations/federation_rules/{federation_rule_id}/archive`

**Requires an OAuth access token with the `org:admin` scope**, from `ant auth login --scope org:admin` or a workload identity federation rule; Admin API keys are not accepted. See [Manage WIF with the Admin API](https://platform.claude.com/docs/en/manage-claude/wif-admin-api?sdk=http).

Archive a federation rule.

Token exchange through this rule stops immediately, but tokens minted
before the rule was archived remain valid until they expire. Archiving
clears the rule's workspace targeting (`workspace_id` and
`workspace_ids` are emptied). The operation is idempotent: re-archiving
returns the rule with its original `archived_at`.

With an OAuth token, you can manage rules whose `oauth_scope` is
`workspace:developer` or `workspace:inference`. For other scopes, you may
need a Console session. See
[Permissions and
constraints](https://platform.claude.com/docs/en/manage-claude/wif-admin-api?sdk=http#permissions-and-constraints).
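
Because archiving is idempotent, a script can retry the call safely and read `archived_at` to confirm the result. A minimal sketch, where `ANTHROPIC_AUTH_TOKEN` holds an `org:admin` OAuth access token; `archive_rule` is a hypothetical helper, and `sed` stands in for a real JSON parser.

```bash
# ANTHROPIC_AUTH_TOKEN holds an OAuth access token with the org:admin scope.
# archive_rule is a hypothetical helper that archives a rule and prints its archived_at.
archive_rule() {
  local rule_id="$1" body
  # Capture the body first so a failed request is not hidden by the pipeline below.
  body=$(curl -sS --fail -X POST \
    "https://api.anthropic.com/v1/organizations/federation_rules/$rule_id/archive" \
    -H 'anthropic-version: 2026-10-21' \
    -H "Authorization: Bearer $ANTHROPIC_AUTH_TOKEN") || return 1
  printf '%s\n' "$body" | sed -n 's/.*"archived_at": *"\([^"]*\)".*/\1/p'
}
```

Running `archive_rule "$FEDERATION_RULE_ID"` twice should print the same timestamp. Record `workspace_id` and `workspace_ids` beforehand if you plan to recreate the rule, since archiving empties them.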

#### Path parameters

- `federation_rule_id: string`

  ID of the federation rule to archive.

#### Headers

- `"anthropic-version": optional string`

  The version of the Claude API you want to use.

  Read more about versioning and our version history in the [versioning documentation](https://platform.claude.com/docs/en/api/versioning?sdk=http).

- `"anthropic-beta": optional array of AnthropicBeta`

  Optional header to specify the beta version(s) you want to use.

  - `string`

  - `"computer-use-2024-10-22"`

  - `"computer-use-2025-01-24"`

  - `"output-128k-2025-02-19"`

  - `"mcp-client-2025-04-04"`

  - `"mcp-client-2025-11-20"`

  - `"dev-full-thinking-2025-05-14"`

  - `"interleaved-thinking-2025-05-14"`

  - `"code-execution-2025-05-22"`

  - `"context-1m-2025-08-07"`

  - `"context-management-2025-06-27"`

  - `"model-context-window-exceeded-2025-08-26"`

  - `"fast-mode-2026-02-01"`

  - `"output-300k-2026-03-24"`

  - `"user-profiles-2026-03-24"`

  - `"user-profiles-2026-08-18"`

  - `"user-profiles-2026-09-04"`

  - `"advisor-tool-2026-03-01"`

  - `"managed-agents-2026-04-01"`

  - `"dreaming-2026-04-21"`

  - `"thinking-token-count-2026-05-13"`

  - `"server-side-fallback-2026-06-01"`

  - `"server-side-fallback-2026-07-01"`

  - `"fallback-credit-2026-06-01"`

  - `"fallback-credit-2026-07-01"`

  - `"agent-memory-2026-07-22"`

  - `"mid-conversation-tool-changes-2026-07-01"`

  - `"compact-2026-01-12"`

  - `"computer-use-2025-11-24"`

  - `"mcp-tunnels-2026-06-22"`

  - `"structured-outputs-2025-11-13"`

  - `"task-budgets-2026-03-13"`

  - `"thinking-display-updates-2026-08-18"`

  - `"mid-conversation-output-config-2026-07-01"`

  - `"thinking-binding-controls-2026-08-01"`

  - `"mid-conversation-system-clear-at-2026-08-21"`

  - `"compact-2026-09-04"`

  - `"inline-tools-2026-09-15"`

  - `"mcp-client-2026-09-15"`

  - `"ce-plugins-2026-09-01"`

  - `"spend-limit-reads-2026-09-26"`

  - `"telemetry-destinations-2026-08-11"`

  - `"webhooks-2026-10-07"`

  - `"admin-user-sign-out-2026-10-08"`

  - `"message-threads-2026-08-12"`

  - `"analytics-usage-cost-2026-08-24"`

  - `"experimental-claude-tag-2026-10-21"`

  - `"admin-ip-allowlist-2026-10-22"`

  - `"ce-claude-code-managed-settings-2026-10-06"`

  - `"ce-connectors-2026-09-16"`

  - `"ce-project-tags-2026-10-09"`

  - `"efs-2026-10-01"`

  - `"google-managed-data-controls-2026-09-01"`

  - `"mcp-client-2026-11-21"`

  - `"platform-efs-attestation-2026-11-05"`

  - `"resumption-2026-10-08"`

  - `"thinking-display-titles-2026-12-01"`

  - `"user-profiles-billing-2026-10-01"`

#### Returns

- `BetaFederationRule object`

  Authorization rule binding an external OIDC identity to Anthropic.

  At token exchange, the rule evaluates its match conditions and mints an
  OAuth access token for the resolved target. The token is scoped to a
  single workspace where the rule is enabled; when the rule is enabled for
  more than one workspace, the caller chooses which at exchange time. For
  rules enabled via `workspace_ids` or `applies_to_all_workspaces`, the
  target service account must be a member of that workspace (it is
  implicitly a member of the default workspace). Rules carrying only the
  legacy `workspace_id` binding do not enforce this membership check.

  - `type: "federation_rule"`

    default: federation_rule

  - `id: string`

    Tagged ID of the federation rule.

  - `applies_to_all_workspaces: boolean`

    When true, this rule is enabled for every workspace in the organization (including workspaces created after the rule), and `workspace_ids` is ignored at exchange time.

  - `archived_at: string or null`

    If set, this rule is archived and rejects token exchange.

    format: date-time

  - `archived_by_actor_id: string or null`

    Tagged ID (`user_`/`svac_`) of the actor that archived this rule.

  - `attributes: map[string] or null`

    CEL expressions extracting named values from claims. Not yet supported; always null.

  - `created_at: string`

    When this rule was created.

    format: date-time

  - `created_by_actor_id: string or null`

    Tagged ID (`user_`/`svac_`) of the actor that created this rule.

  - `description: string or null`

    Optional free-text description.

  - `issuer_id: string`

    Tagged ID of the issuer whose tokens this rule accepts.

  - `issuer_name: string or null`

    Issuer's display name at read time.

  - `match: BetaFederationRuleMatch`

    Conditions the verified JWT must satisfy for this rule to apply. All populated matcher fields must pass.

    - `audience: optional string or null`

      Exact match against the `aud` claim (against any element if `aud` is an array). When omitted, the JWT's `aud` must still equal Anthropic's expected audience for the issuer; setting this field overrides that default.

      maxLength: 1024

    - `claims: optional map[string] or null`

      Exact-match `{claim: value}` pairs against top-level claims. Only string-valued claims can be matched; use `condition` for non-string claims.

    - `condition: optional string or null`

      CEL expression over claims for logic the structural fields can't express. Must evaluate to a boolean and may reference only the `claims` variable; a constant-true expression (such as `true`) is rejected with 400.

      maxLength: 4096

    - `subject_prefix: optional string or null`

      Matches the verified JWT's `sub` claim. The match is exact unless the value ends with `*`, in which case it is a prefix match. Example: `repo:my-org/my-repo:ref:refs/heads/main`.

      maxLength: 1024

  - `name: string`

    Admin-chosen slug identifier.

  - `oauth_scope: string`

    Space-separated OAuth scopes granted on the minted token.

  - `target: BetaServiceAccountTarget`

    What this rule targets. Check `type` before reading the other fields. Tokens minted via a rule whose target `type` is `service_account` act as that service account.

    - `type: "service_account"`

    - `service_account_id: string`

      Tagged ID of the service account to mint tokens for.

    - `service_account_name: optional string or null`

      Service account's display name at read time. Ignored on writes.

  - `token_lifetime_seconds: number`

    Lifetime in seconds of access tokens minted via this rule. Minted tokens are capped at `max(60, min(this value, 2 × remaining assertion validity))` seconds.

  - `updated_at: string`

    When this rule was last updated.

    format: date-time

  - `updated_by_actor_id: string or null`

    Tagged ID (`user_`/`svac_`) of the actor that last updated this rule.

  - `workspace_id: string or null`

    Legacy single-workspace binding. Prefer `workspace_ids` and the `/federation_rules/{federation_rule_id}/workspaces` sub-resource for managing workspace enablement.

  - `workspace_ids: array of string`

    Tagged IDs of the workspaces this rule is enabled for. May be empty for older rules that only carry the legacy `workspace_id` binding. Ignored at exchange time when `applies_to_all_workspaces` is true (the list may still be non-empty).
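
The exact-versus-prefix behavior of `match.subject_prefix` can be sketched locally, which may help when checking a value before saving a rule. This is a minimal sketch of the documented behavior, not the server's implementation; `subject_matches` is a hypothetical helper and the sample subjects are illustrative.

```bash
# Hypothetical helper, not part of the API.
# Succeeds when the JWT `sub` claim ($2) satisfies `subject_prefix` ($1).
subject_matches() {
  local pattern="$1" sub="$2" prefix
  case "$pattern" in
    *\*)
      # Trailing "*": drop it and compare the rest as a literal prefix.
      prefix="${pattern%\*}"
      case "$sub" in
        "$prefix"*) return 0 ;;
        *) return 1 ;;
      esac
      ;;
    *)
      # No trailing "*": require an exact match.
      [ "$sub" = "$pattern" ]
      ;;
  esac
}

# Illustrative subjects.
if subject_matches 'repo:my-org/my-repo:*' 'repo:my-org/my-repo:ref:refs/heads/dev'; then
  echo "prefix: match"
fi
if ! subject_matches 'repo:my-org/my-repo:ref:refs/heads/main' 'repo:my-org/my-repo:ref:refs/heads/main-old'; then
  echo "exact: no match"
fi
```

Where the `*` goes matters: `repo:my-org/my-repo*` would also accept subjects from a repository named `my-repo-fork`, while `repo:my-org/my-repo:*` would not.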

#### Errors

Any method can also return the general [HTTP errors](https://platform.claude.com/docs/en/api/errors?sdk=http).

Each code below is the value of `error.details.error_code` in the response body.

- `sandbox_egress_restricted` (HTTP status 403)

  The request came from a Claude sandbox with restricted network access, and such sandboxes are not allowed to make this request. Send it from outside the sandbox, or from a sandbox with unrestricted network access.
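
A script can branch on this code rather than on the HTTP status alone. The following is a minimal sketch: `error_code` is a hypothetical helper, and the sample body is an assumption trimmed to the documented `error.details.error_code` path.

```bash
# Hypothetical helper: prints the first "error_code" string value found on stdin.
error_code() {
  sed -n 's/.*"error_code"[[:space:]]*:[[:space:]]*"\([^"]*\)".*/\1/p' | head -n 1
}

# Assumed sample body, trimmed to the documented path.
body='{"error": {"details": {"error_code": "sandbox_egress_restricted"}}}'

code="$(printf '%s\n' "$body" | error_code)"
if [ "$code" = "sandbox_egress_restricted" ]; then
  echo "Resend from outside the restricted sandbox."
fi
```

The `sed` pattern avoids extra dependencies but does not parse JSON; where `jq` is available, `jq -r '.error.details.error_code'` is more robust.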

#### Example

```bash
curl https://api.anthropic.com/v1/organizations/federation_rules/$FEDERATION_RULE_ID/archive \
    -X POST \
    -H 'Content-Length: 0' \
    -H 'anthropic-version: 2026-10-21' \
    -H "Authorization: Bearer $ANTHROPIC_API_KEY"
```

##### Response (200)

```json
{
  "id": "fdrl_01SDCCSbTxrXDpWc1phhtcfK",
  "applies_to_all_workspaces": true,
  "archived_at": "2019-12-27T18:11:19.117Z",
  "archived_by_actor_id": "archived_by_actor_id",
  "attributes": {
    "foo": "string"
  },
  "created_at": "2024-10-30T23:58:27.427722Z",
  "created_by_actor_id": "created_by_actor_id",
  "description": "description",
  "issuer_id": "issuer_id",
  "issuer_name": "issuer_name",
  "match": {
    "audience": "audience",
    "claims": {
      "foo": "string"
    },
    "condition": "condition",
    "subject_prefix": "subject_prefix"
  },
  "name": "prod-deploy-pipeline",
  "oauth_scope": "oauth_scope",
  "target": {
    "service_account_id": "svac_01SDCCSbTxrXDpWc1phhtcfK",
    "type": "service_account",
    "service_account_name": "service_account_name"
  },
  "token_lifetime_seconds": 0,
  "type": "federation_rule",
  "updated_at": "2024-10-30T23:58:27.427722Z",
  "updated_by_actor_id": "updated_by_actor_id",
  "workspace_id": "workspace_id",
  "workspace_ids": [
    "string"
  ]
}
```
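
A minted token's lifetime can differ from the rule's `token_lifetime_seconds`, because the cap also depends on how long the presented assertion remains valid. A minimal sketch of the documented formula `max(60, min(this value, 2 × remaining assertion validity))` follows; `lifetime_cap` is a hypothetical helper and the inputs are illustrative.

```bash
# Hypothetical helper: prints the lifetime cap in seconds.
#   $1 = token_lifetime_seconds configured on the rule
#   $2 = remaining validity of the assertion (JWT), in seconds
lifetime_cap() {
  local configured="$1" remaining="$2" cap
  cap=$((2 * remaining))
  # min(configured, 2 * remaining)
  if [ "$configured" -lt "$cap" ]; then cap="$configured"; fi
  # max(60, ...)
  if [ "$cap" -lt 60 ]; then cap=60; fi
  echo "$cap"
}

lifetime_cap 3600 3000  # prints 3600: the configured value is the limit
lifetime_cap 3600 300   # prints 600: the assertion's remaining validity is the limit
lifetime_cap 3600 10    # prints 60: the floor applies
```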

## Federation › Rules › Workspaces

### Add Federation Rule Workspace

**POST** `/v1/organizations/federation_rules/{federation_rule_id}/workspaces`

**Requires an OAuth access token with the `org:admin` scope**, from `ant auth login --scope org:admin` or a workload identity federation rule; Admin API keys are not accepted. See [Manage WIF with the Admin API](https://platform.claude.com/docs/en/manage-claude/wif-admin-api?sdk=http).

Enable a federation rule for a workspace.

This operation is idempotent: re-enabling returns the existing
enablement. The rule and workspace must both belong to your
organization, and archived rules are rejected with 400.

Enablement does not check whether the rule's target service account is a
member of the workspace. That check happens later: token exchange into
this workspace is rejected unless the target is a member (it is
implicitly a member of the default workspace).

With an OAuth token, you can manage rules whose `oauth_scope` is
`workspace:developer` or `workspace:inference`. For other scopes, you may
need a Console session. See
[Permissions and constraints](https://platform.claude.com/docs/en/manage-claude/wif-admin-api?sdk=http#permissions-and-constraints).
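
Because membership is enforced only at exchange time, it can be worth checking before enabling a workspace. This is a minimal sketch of that condition, assuming you already know the default workspace ID and the workspaces the service account belongs to; `membership_ok` is a hypothetical helper and the IDs are placeholders.

```bash
# Hypothetical helper, not part of the API.
# Usage: membership_ok WORKSPACE DEFAULT_WORKSPACE [MEMBER_WORKSPACE...]
membership_ok() {
  local workspace="$1" default_workspace="$2" member
  shift 2
  # The service account is implicitly a member of the default workspace.
  if [ "$workspace" = "$default_workspace" ]; then return 0; fi
  # Otherwise it needs an explicit membership.
  for member in "$@"; do
    if [ "$member" = "$workspace" ]; then return 0; fi
  done
  return 1
}

# Placeholder IDs: the account belongs only to wrkspc_staging.
if ! membership_ok wrkspc_prod wrkspc_default wrkspc_staging; then
  echo "Enablement would succeed, but token exchange would be rejected."
fi
```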

#### Path parameters

- `federation_rule_id: string`

  ID of the federation rule.

#### Headers

- `"anthropic-version": optional string`

  The version of the Claude API you want to use.

  Read more about versioning and our version history [here](https://platform.claude.com/docs/en/api/versioning?sdk=http).

- `"anthropic-beta": optional array of AnthropicBeta`

  Optional header to specify the beta version(s) you want to use.

  - `string`

  - `"computer-use-2024-10-22"`

  - `"computer-use-2025-01-24"`

  - `"output-128k-2025-02-19"`

  - `"mcp-client-2025-04-04"`

  - `"mcp-client-2025-11-20"`

  - `"dev-full-thinking-2025-05-14"`

  - `"interleaved-thinking-2025-05-14"`

  - `"code-execution-2025-05-22"`

  - `"context-1m-2025-08-07"`

  - `"context-management-2025-06-27"`

  - `"model-context-window-exceeded-2025-08-26"`

  - `"fast-mode-2026-02-01"`

  - `"output-300k-2026-03-24"`

  - `"user-profiles-2026-03-24"`

  - `"user-profiles-2026-08-18"`

  - `"user-profiles-2026-09-04"`

  - `"advisor-tool-2026-03-01"`

  - `"managed-agents-2026-04-01"`

  - `"dreaming-2026-04-21"`

  - `"thinking-token-count-2026-05-13"`

  - `"server-side-fallback-2026-06-01"`

  - `"server-side-fallback-2026-07-01"`

  - `"fallback-credit-2026-06-01"`

  - `"fallback-credit-2026-07-01"`

  - `"agent-memory-2026-07-22"`

  - `"mid-conversation-tool-changes-2026-07-01"`

  - `"compact-2026-01-12"`

  - `"computer-use-2025-11-24"`

  - `"mcp-tunnels-2026-06-22"`

  - `"structured-outputs-2025-11-13"`

  - `"task-budgets-2026-03-13"`

  - `"thinking-display-updates-2026-08-18"`

  - `"mid-conversation-output-config-2026-07-01"`

  - `"thinking-binding-controls-2026-08-01"`

  - `"mid-conversation-system-clear-at-2026-08-21"`

  - `"compact-2026-09-04"`

  - `"inline-tools-2026-09-15"`

  - `"mcp-client-2026-09-15"`

  - `"ce-plugins-2026-09-01"`

  - `"spend-limit-reads-2026-09-26"`

  - `"telemetry-destinations-2026-08-11"`

  - `"webhooks-2026-10-07"`

  - `"admin-user-sign-out-2026-10-08"`

  - `"message-threads-2026-08-12"`

  - `"analytics-usage-cost-2026-08-24"`

  - `"experimental-claude-tag-2026-10-21"`

  - `"admin-ip-allowlist-2026-10-22"`

  - `"ce-claude-code-managed-settings-2026-10-06"`

  - `"ce-connectors-2026-09-16"`

  - `"ce-project-tags-2026-10-09"`

  - `"efs-2026-10-01"`

  - `"google-managed-data-controls-2026-09-01"`

  - `"mcp-client-2026-11-21"`

  - `"platform-efs-attestation-2026-11-05"`

  - `"resumption-2026-10-08"`

  - `"thinking-display-titles-2026-12-01"`

  - `"user-profiles-billing-2026-10-01"`

#### Body parameters

- `workspace_id: string`

  Tagged ID of the workspace to enable this rule for.

#### Returns

- `BetaFederationRuleWorkspace object`

  - `type: "federation_rule_workspace"`

    default: federation_rule_workspace

  - `created_at: string`

    When this workspace was enabled for the rule.

    format: date-time

  - `created_by_actor_id: string or null`

    Tagged ID (`user_...` or `svac_...`) of the actor that enabled this workspace for the rule, if known.

  - `federation_rule_id: string`

    Tagged ID of the federation rule.

  - `workspace_id: string`

    Tagged ID of the workspace this rule is enabled for.

  - `workspace_name: string or null`

    Workspace display name. Populated when listing; null in the enable response.

#### Errors

Any method can also return the general [HTTP errors](https://platform.claude.com/docs/en/api/errors?sdk=http).

Each code below is the value of `error.details.error_code` in the response body.

- `sandbox_egress_restricted` (HTTP status 403)

  The request came from a Claude sandbox with restricted network access, and such sandboxes are not allowed to make this request. Send it from outside the sandbox, or from a sandbox with unrestricted network access.

#### Example

```bash
curl https://api.anthropic.com/v1/organizations/federation_rules/$FEDERATION_RULE_ID/workspaces \
    -H 'Content-Type: application/json' \
    -H 'anthropic-version: 2026-10-21' \
    -H "Authorization: Bearer $ANTHROPIC_API_KEY" \
    -d '{
          "workspace_id": "wrkspc_01AbCdEfGhJkLmNpQrStUvWx"
        }'
```

##### Response (200)

```json
{
  "created_at": "2024-10-30T23:58:27.427722Z",
  "created_by_actor_id": "created_by_actor_id",
  "federation_rule_id": "federation_rule_id",
  "type": "federation_rule_workspace",
  "workspace_id": "workspace_id",
  "workspace_name": "workspace_name"
}
```
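
Each request enables one workspace, so enabling several takes a loop. A minimal sketch follows, with an `org:admin` OAuth access token in `ANTHROPIC_AUTH_TOKEN`; `enable_rule_for_workspaces` is a hypothetical helper.

```bash
# Hypothetical helper. ANTHROPIC_AUTH_TOKEN holds an org:admin OAuth token.
# Usage: enable_rule_for_workspaces RULE_ID WORKSPACE_ID...
enable_rule_for_workspaces() {
  local rule_id="$1" workspace_id
  shift
  for workspace_id in "$@"; do
    # --fail turns HTTP errors (such as 400 for an archived rule) into a nonzero exit.
    curl --silent --show-error --fail \
      "https://api.anthropic.com/v1/organizations/federation_rules/$rule_id/workspaces" \
      -H 'Content-Type: application/json' \
      -H 'anthropic-version: 2026-10-21' \
      -H "Authorization: Bearer $ANTHROPIC_AUTH_TOKEN" \
      -d "{\"workspace_id\": \"$workspace_id\"}" || return 1
    # Separate one response body from the next.
    echo
  done
}
```

The loop stops at the first failure. Since re-enabling returns the existing enablement, rerunning it with the same list should be safe.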

### List Federation Rule Workspaces

**GET** `/v1/organizations/federation_rules/{federation_rule_id}/workspaces`

**Requires an OAuth access token with the `org:admin` scope**, from `ant auth login --scope org:admin` or a workload identity federation rule; Admin API keys are not accepted. See [Manage WIF with the Admin API](https://platform.claude.com/docs/en/manage-claude/wif-admin-api?sdk=http).

List workspaces where this federation rule is enabled.

All workspace enablements are returned in a single response: the `limit`
and `page` parameters are accepted but have no effect, and `next_page` is
always `null`. The list contains explicit per-workspace enablements only;
for rules with `applies_to_all_workspaces` or a legacy single
`workspace_id`, check those fields on the rule itself.
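
To decide whether a rule covers a given workspace, a client can combine this list with the two fields on the rule. This is a minimal sketch; `rule_enabled_for` is a hypothetical helper and the IDs are placeholders.

```bash
# Hypothetical helper, not part of the API.
# Usage: rule_enabled_for WORKSPACE APPLIES_TO_ALL LEGACY_WORKSPACE_ID [LISTED_ID...]
# Pass an empty string for LEGACY_WORKSPACE_ID when the rule's workspace_id is null.
rule_enabled_for() {
  local workspace="$1" applies_to_all="$2" legacy_id="$3" listed
  shift 3
  # applies_to_all_workspaces covers every workspace, whatever the list contains.
  if [ "$applies_to_all" = "true" ]; then return 0; fi
  # A legacy single workspace_id is checked on the rule itself.
  if [ -n "$legacy_id" ] && [ "$legacy_id" = "$workspace" ]; then return 0; fi
  # Explicit enablements returned by this endpoint.
  for listed in "$@"; do
    if [ "$listed" = "$workspace" ]; then return 0; fi
  done
  return 1
}

# Placeholder IDs: an empty list does not mean the rule is unused.
if rule_enabled_for wrkspc_prod true ""; then
  echo "enabled via applies_to_all_workspaces"
fi
```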

#### Path parameters

- `federation_rule_id: string`

  ID of the federation rule.

#### Query parameters

- `limit: optional number`

  Number of results per page. Accepted but has no effect on this endpoint.

  default: 20, minimum: 1, maximum: 100

- `page: optional string`

  Opaque cursor from a previous response's `next_page`. Accepted but has no effect on this endpoint.

#### Headers

- `"anthropic-version": optional string`

  The version of the Claude API you want to use.

  Read more about versioning and our version history [here](https://platform.claude.com/docs/en/api/versioning?sdk=http).

- `"anthropic-beta": optional array of AnthropicBeta`

  Optional header to specify the beta version(s) you want to use.

  - `string`

  - `"computer-use-2024-10-22"`

  - `"computer-use-2025-01-24"`

  - `"output-128k-2025-02-19"`

  - `"mcp-client-2025-04-04"`

  - `"mcp-client-2025-11-20"`

  - `"dev-full-thinking-2025-05-14"`

  - `"interleaved-thinking-2025-05-14"`

  - `"code-execution-2025-05-22"`

  - `"context-1m-2025-08-07"`

  - `"context-management-2025-06-27"`

  - `"model-context-window-exceeded-2025-08-26"`

  - `"fast-mode-2026-02-01"`

  - `"output-300k-2026-03-24"`

  - `"user-profiles-2026-03-24"`

  - `"user-profiles-2026-08-18"`

  - `"user-profiles-2026-09-04"`

  - `"advisor-tool-2026-03-01"`

  - `"managed-agents-2026-04-01"`

  - `"dreaming-2026-04-21"`

  - `"thinking-token-count-2026-05-13"`

  - `"server-side-fallback-2026-06-01"`

  - `"server-side-fallback-2026-07-01"`

  - `"fallback-credit-2026-06-01"`

  - `"fallback-credit-2026-07-01"`

  - `"agent-memory-2026-07-22"`

  - `"mid-conversation-tool-changes-2026-07-01"`

  - `"compact-2026-01-12"`

  - `"computer-use-2025-11-24"`

  - `"mcp-tunnels-2026-06-22"`

  - `"structured-outputs-2025-11-13"`

  - `"task-budgets-2026-03-13"`

  - `"thinking-display-updates-2026-08-18"`

  - `"mid-conversation-output-config-2026-07-01"`

  - `"thinking-binding-controls-2026-08-01"`

  - `"mid-conversation-system-clear-at-2026-08-21"`

  - `"compact-2026-09-04"`

  - `"inline-tools-2026-09-15"`

  - `"mcp-client-2026-09-15"`

  - `"ce-plugins-2026-09-01"`

  - `"spend-limit-reads-2026-09-26"`

  - `"telemetry-destinations-2026-08-11"`

  - `"webhooks-2026-10-07"`

  - `"admin-user-sign-out-2026-10-08"`

  - `"message-threads-2026-08-12"`

  - `"analytics-usage-cost-2026-08-24"`

  - `"experimental-claude-tag-2026-10-21"`

  - `"admin-ip-allowlist-2026-10-22"`

  - `"ce-claude-code-managed-settings-2026-10-06"`

  - `"ce-connectors-2026-09-16"`

  - `"ce-project-tags-2026-10-09"`

  - `"efs-2026-10-01"`

  - `"google-managed-data-controls-2026-09-01"`

  - `"mcp-client-2026-11-21"`

  - `"platform-efs-attestation-2026-11-05"`

  - `"resumption-2026-10-08"`

  - `"thinking-display-titles-2026-12-01"`

  - `"user-profiles-billing-2026-10-01"`

#### Returns

- `data: array of BetaFederationRuleWorkspace`

  - `type: "federation_rule_workspace"`

    default: federation_rule_workspace

  - `created_at: string`

    When this workspace was enabled for the rule.

    format: date-time

  - `created_by_actor_id: string or null`

    Tagged ID (`user_...` or `svac_...`) of the actor that enabled this workspace for the rule, if known.

  - `federation_rule_id: string`

    Tagged ID of the federation rule.

  - `workspace_id: string`

    Tagged ID of the workspace this rule is enabled for.

  - `workspace_name: string or null`

    Workspace display name. Populated when listing; null in the enable response.

- `next_page: string or null`

  Opaque cursor for the next page. Always null for this endpoint, which returns all results in a single response.

#### Example

```bash
curl https://api.anthropic.com/v1/organizations/federation_rules/$FEDERATION_RULE_ID/workspaces \
    -H 'anthropic-version: 2026-10-21' \
    -H "Authorization: Bearer $ANTHROPIC_API_KEY"
```

##### Response (200)

```json
{
  "data": [
    {
      "created_at": "2024-10-30T23:58:27.427722Z",
      "created_by_actor_id": "created_by_actor_id",
      "federation_rule_id": "federation_rule_id",
      "type": "federation_rule_workspace",
      "workspace_id": "workspace_id",
      "workspace_name": "workspace_name"
    }
  ],
  "next_page": "next_page"
}
```

### Remove Federation Rule Workspace

**DELETE** `/v1/organizations/federation_rules/{federation_rule_id}/workspaces/{workspace_id}`

**Requires an OAuth access token with the `org:admin` scope**, from `ant auth login --scope org:admin` or a workload identity federation rule; Admin API keys are not accepted. See [Manage WIF with the Admin API](https://platform.claude.com/docs/en/manage-claude/wif-admin-api?sdk=http).

Disable a federation rule for a workspace.

This operation is idempotent: it succeeds even if the enablement was
already removed.

With an OAuth token, you can manage rules whose `oauth_scope` is
`workspace:developer` or `workspace:inference`. For other scopes, you may
need a Console session. See
[Permissions and constraints](https://platform.claude.com/docs/en/manage-claude/wif-admin-api?sdk=http#permissions-and-constraints).
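
Because removal is idempotent, retrying after a transient failure should be safe. A minimal sketch using curl's `--retry` option follows, assuming an `org:admin` OAuth access token in a variable named `ANTHROPIC_OAUTH_TOKEN` (a placeholder name); `disable_rule_for_workspace` and the retry count are illustrative.

```bash
# Hypothetical helper. Assumes ANTHROPIC_OAUTH_TOKEN holds an org:admin OAuth token.
# Usage: disable_rule_for_workspace RULE_ID WORKSPACE_ID
disable_rule_for_workspace() {
  local rule_id="$1" workspace_id="$2"
  # --retry repeats the request on transient errors such as timeouts or HTTP 503;
  # the count of 3 is an arbitrary choice.
  curl --silent --show-error --fail --retry 3 \
    -X DELETE \
    "https://api.anthropic.com/v1/organizations/federation_rules/$rule_id/workspaces/$workspace_id" \
    -H 'anthropic-version: 2026-10-21' \
    -H "Authorization: Bearer $ANTHROPIC_OAUTH_TOKEN"
}
```

Removing an explicit enablement is unlikely to block exchange while `applies_to_all_workspaces` is true, since `workspace_ids` is ignored at exchange time in that case.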

#### Path parameters

- `federation_rule_id: string`

  ID of the federation rule.

- `workspace_id: string`

  ID of the workspace to disable the rule for.

#### Headers

- `"anthropic-version": optional string`

  The version of the Claude API you want to use.

  Read more about versioning and our version history [here](https://platform.claude.com/docs/en/api/versioning?sdk=http).

- `"anthropic-beta": optional array of AnthropicBeta`

  Optional header to specify the beta version(s) you want to use.

  - `string`

  - `"computer-use-2024-10-22"`

  - `"computer-use-2025-01-24"`

  - `"output-128k-2025-02-19"`

  - `"mcp-client-2025-04-04"`

  - `"mcp-client-2025-11-20"`

  - `"dev-full-thinking-2025-05-14"`

  - `"interleaved-thinking-2025-05-14"`

  - `"code-execution-2025-05-22"`

  - `"context-1m-2025-08-07"`

  - `"context-management-2025-06-27"`

  - `"model-context-window-exceeded-2025-08-26"`

  - `"fast-mode-2026-02-01"`

  - `"output-300k-2026-03-24"`

  - `"user-profiles-2026-03-24"`

  - `"user-profiles-2026-08-18"`

  - `"user-profiles-2026-09-04"`

  - `"advisor-tool-2026-03-01"`

  - `"managed-agents-2026-04-01"`

  - `"dreaming-2026-04-21"`

  - `"thinking-token-count-2026-05-13"`

  - `"server-side-fallback-2026-06-01"`

  - `"server-side-fallback-2026-07-01"`

  - `"fallback-credit-2026-06-01"`

  - `"fallback-credit-2026-07-01"`

  - `"agent-memory-2026-07-22"`

  - `"mid-conversation-tool-changes-2026-07-01"`

  - `"compact-2026-01-12"`

  - `"computer-use-2025-11-24"`

  - `"mcp-tunnels-2026-06-22"`

  - `"structured-outputs-2025-11-13"`

  - `"task-budgets-2026-03-13"`

  - `"thinking-display-updates-2026-08-18"`

  - `"mid-conversation-output-config-2026-07-01"`

  - `"thinking-binding-controls-2026-08-01"`

  - `"mid-conversation-system-clear-at-2026-08-21"`

  - `"compact-2026-09-04"`

  - `"inline-tools-2026-09-15"`

  - `"mcp-client-2026-09-15"`

  - `"ce-plugins-2026-09-01"`

  - `"spend-limit-reads-2026-09-26"`

  - `"telemetry-destinations-2026-08-11"`

  - `"webhooks-2026-10-07"`

  - `"admin-user-sign-out-2026-10-08"`

  - `"message-threads-2026-08-12"`

  - `"analytics-usage-cost-2026-08-24"`

  - `"experimental-claude-tag-2026-10-21"`

  - `"admin-ip-allowlist-2026-10-22"`

  - `"ce-claude-code-managed-settings-2026-10-06"`

  - `"ce-connectors-2026-09-16"`

  - `"ce-project-tags-2026-10-09"`

  - `"efs-2026-10-01"`

  - `"google-managed-data-controls-2026-09-01"`

  - `"mcp-client-2026-11-21"`

  - `"platform-efs-attestation-2026-11-05"`

  - `"resumption-2026-10-08"`

  - `"thinking-display-titles-2026-12-01"`

  - `"user-profiles-billing-2026-10-01"`

#### Returns

- `type: "federation_rule_workspace_deleted"`

  default: federation_rule_workspace_deleted

- `federation_rule_id: string`

  Tagged ID of the federation rule.

- `workspace_id: string`

  Tagged ID of the workspace named in the delete request. Removal is idempotent.

#### Errors

Any method can also return the general [HTTP errors](https://platform.claude.com/docs/en/api/errors?sdk=http).

Each code below is the value of `error.details.error_code` in the response body.

- `sandbox_egress_restricted` (HTTP status 403)

  The request came from a Claude sandbox with restricted network access, and such sandboxes are not allowed to make this request. Send it from outside the sandbox, or from a sandbox with unrestricted network access.

#### Example

```bash
curl https://api.anthropic.com/v1/organizations/federation_rules/$FEDERATION_RULE_ID/workspaces/$WORKSPACE_ID \
    -X DELETE \
    -H 'anthropic-version: 2026-10-21' \
    -H "Authorization: Bearer $ANTHROPIC_API_KEY"
```

##### Response (200)

```json
{
  "federation_rule_id": "federation_rule_id",
  "type": "federation_rule_workspace_deleted",
  "workspace_id": "workspace_id"
}
```