---
title: Files
url: https://platform.claude.com/docs/en/api/beta/files
---

# Files

## Upload File

**POST** `/v1/files`

Uploads a file as multipart form data and returns its metadata.

### Headers

- `"anthropic-version": optional string`

  The version of the Claude API you want to use.

  Read more about [versioning and our version history](https://platform.claude.com/docs/en/api/versioning?sdk=http).

- `"anthropic-beta": optional array of AnthropicBeta`

  Optional header to specify the beta version(s) you want to use.

  - `string`

  - `"computer-use-2024-10-22"`

  - `"computer-use-2025-01-24"`

  - `"output-128k-2025-02-19"`

  - `"mcp-client-2025-04-04"`

  - `"mcp-client-2025-11-20"`

  - `"dev-full-thinking-2025-05-14"`

  - `"interleaved-thinking-2025-05-14"`

  - `"code-execution-2025-05-22"`

  - `"context-1m-2025-08-07"`

  - `"context-management-2025-06-27"`

  - `"model-context-window-exceeded-2025-08-26"`

  - `"fast-mode-2026-02-01"`

  - `"output-300k-2026-03-24"`

  - `"user-profiles-2026-03-24"`

  - `"user-profiles-2026-08-18"`

  - `"user-profiles-2026-09-04"`

  - `"advisor-tool-2026-03-01"`

  - `"managed-agents-2026-04-01"`

  - `"dreaming-2026-04-21"`

  - `"thinking-token-count-2026-05-13"`

  - `"server-side-fallback-2026-06-01"`

  - `"server-side-fallback-2026-07-01"`

  - `"fallback-credit-2026-06-01"`

  - `"fallback-credit-2026-07-01"`

  - `"agent-memory-2026-07-22"`

  - `"mid-conversation-tool-changes-2026-07-01"`

  - `"compact-2026-01-12"`

  - `"computer-use-2025-11-24"`

  - `"mcp-tunnels-2026-06-22"`

  - `"structured-outputs-2025-11-13"`

  - `"task-budgets-2026-03-13"`

  - `"thinking-display-updates-2026-08-18"`

  - `"mid-conversation-output-config-2026-07-01"`

  - `"thinking-binding-controls-2026-08-01"`

  - `"mid-conversation-system-clear-at-2026-08-21"`

  - `"compact-2026-09-04"`

  - `"inline-tools-2026-09-15"`

  - `"mcp-client-2026-09-15"`

  - `"ce-plugins-2026-09-01"`

  - `"spend-limit-reads-2026-09-26"`

  - `"telemetry-destinations-2026-08-11"`

  - `"webhooks-2026-10-07"`

  - `"admin-user-sign-out-2026-10-08"`

  - `"message-threads-2026-08-12"`

  - `"analytics-usage-cost-2026-08-24"`

  - `"experimental-claude-tag-2026-10-21"`

  - `"admin-ip-allowlist-2026-10-22"`

  - `"ce-claude-code-managed-settings-2026-10-06"`

  - `"ce-connectors-2026-09-16"`

  - `"ce-project-tags-2026-10-09"`

  - `"efs-2026-10-01"`

  - `"google-managed-data-controls-2026-09-01"`

  - `"mcp-client-2026-11-21"`

  - `"platform-efs-attestation-2026-11-05"`

  - `"resumption-2026-10-08"`

  - `"thinking-display-titles-2026-12-01"`

  - `"user-profiles-billing-2026-10-01"`

- `"anthropic-workspace-id": optional string`

  Optional header to select the Workspace for this request. The value is a Workspace ID (for example, `wrkspc_011CZkZaBF1tNoB5wlCeusgy`).

  Only needed for credentials that can act on more than one Workspace. A credential that belongs to a specific Workspace may omit it; if sent, it must match that Workspace.
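
The optional headers above can be attached only when they apply, as in this minimal sketch. The function `files_request` and the variables `BETAS` and `WORKSPACE_ID` are hypothetical names, and the sketch assumes that several beta versions are sent as one comma-separated header value.

```bash
# files_request, BETAS, and WORKSPACE_ID are hypothetical names for illustration.
# Usage: files_request ENDPOINT [extra curl arguments...]
files_request() {
  local endpoint="$1"
  shift

  # Assumption: multiple beta versions share one comma-separated header value.
  if [ -n "${BETAS:-}" ]; then
    set -- -H "anthropic-beta: $BETAS" "$@"
  fi

  # Send the Workspace header only when a Workspace has been selected.
  if [ -n "${WORKSPACE_ID:-}" ]; then
    set -- -H "anthropic-workspace-id: $WORKSPACE_ID" "$@"
  fi

  curl -sS "https://api.anthropic.com$endpoint" \
    -H 'anthropic-version: 2026-10-21' \
    -H "Authorization: Bearer $ANTHROPIC_API_KEY" \
    "$@"
}
```

For example, `WORKSPACE_ID=wrkspc_011CZkZaBF1tNoB5wlCeusgy files_request /v1/files -F 'file=@/path/to/file'` would upload into that Workspace.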

### Body parameters (form-data)

- `file: file`

  The file to upload. Only the final path component of the multipart part's `filename` is kept. If `filename` is absent or empty, it is replaced with `unnamed` plus the extension for the file's stored `mime_type`, when that extension is known.

  format: binary

- `expires_in_seconds: optional number`

  Seconds from upload until the file expires and its bytes become permanently unavailable. Must be between 3600 (one hour) and 7776000 (ninety days).

  minimum: 3600, maximum: 7776000
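
A minimal sketch of an upload that sets both body parameters and checks the expiry range before sending. The function name `upload_with_expiry` and the client-side check are assumptions for illustration; the bounds come from the parameter definition above.

```bash
# upload_with_expiry is a hypothetical helper name.
# Usage: upload_with_expiry FILE SECONDS
upload_with_expiry() {
  local file="$1" ttl="$2"

  # Reject non-integers and values outside one hour to ninety days.
  if ! { [ "$ttl" -ge 3600 ] && [ "$ttl" -le 7776000 ]; } 2>/dev/null; then
    echo "expires_in_seconds must be between 3600 and 7776000" >&2
    return 2
  fi

  # The inner quotes let curl accept paths that contain commas or semicolons.
  curl -sS https://api.anthropic.com/v1/files \
    -H 'anthropic-version: 2026-10-21' \
    -H "Authorization: Bearer $ANTHROPIC_API_KEY" \
    -F "file=@\"$file\"" \
    -F "expires_in_seconds=$ttl"
}
```

For example, `upload_with_expiry /path/to/file $((30 * 24 * 3600))` requests a thirty-day lifetime (2592000 seconds).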

### Returns

- `BetaFileMetadata object`

  - `type: "file"`

    Object type.

    For files, this is always `"file"`.

  - `id: string`

    Unique object identifier.

    The format and length of IDs may change over time.

  - `created_at: string`

    RFC 3339 datetime string representing when the file was created.

    format: date-time

  - `filename: string`

    Original filename of the uploaded file.

    minLength: 1, maxLength: 500

  - `mime_type: string`

    MIME type of the file.

    minLength: 1, maxLength: 255

  - `size_bytes: number`

    Size of the file in bytes.

    minimum: 0

  - `downloadable: optional boolean`

    Whether the file can be downloaded.

    default: false

  - `expires_at: optional string or null`

    RFC 3339 datetime string representing when the file will expire and become unavailable for download. Null if the file does not expire. For files uploaded with `expires_in_seconds`, this is the upload time plus that value.

    format: date-time

  - `scope: optional BetaFileScope or null`

    The scope of this file, indicating the context in which it was created (e.g., a session).

    - `type: "session"`

      The type of scope (e.g., `"session"`).

    - `id: string`

      The ID of the scoping resource (e.g., the session ID).

### Errors

Any method can also return the general [HTTP errors](https://platform.claude.com/docs/en/api/errors?sdk=http).

Each code below is the value of `error.details.error_code` in the response body.

- `claude_code_key_creator_not_member` (HTTP status 400)

  The API key belongs to the Claude Code workspace, and the user who created it is no longer a member of the organization or of that workspace.

- `cmek_key_disabled` (HTTP status 400)

  The workspace's customer-managed encryption key is disabled or revoked. Re-enable the key, then retry.

- `cmek_key_network_blocked` (HTTP status 400)

  The key management service's network access controls blocked the request to the workspace's customer-managed encryption key. The key itself may be healthy.

- `organization_on_hold` (HTTP status 400)

  Anthropic has disabled the organization for trust and safety reasons. An organization disabled for any other reason, such as billing, does not get this code. `appeal_url`, when present, is where the organization can appeal.

- `storage_quota_exceeded` (HTTP status 400)

  The organization's file storage quota is exhausted. Delete files to free up space, then retry the upload.
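
Because all of these codes share HTTP status 400, a client has to branch on `error.details.error_code` rather than on the status. The sketch below shows one way to do that; `upload_error_hint` is a hypothetical name, and it assumes the key `error_code` appears only at that path in the body.

```bash
# upload_error_hint is a hypothetical helper name.
# Reads an error response body on stdin and prints a suggested next step.
upload_error_hint() {
  local code
  # Assumption: "error_code" occurs only under error.details.
  code=$(sed -n 's/.*"error_code" *: *"\([^"]*\)".*/\1/p' | head -n 1)

  case "$code" in
    storage_quota_exceeded)
      echo "delete files, then retry" ;;
    cmek_key_disabled)
      echo "re-enable the encryption key, then retry" ;;
    cmek_key_network_blocked)
      echo "check the key management service's network access controls" ;;
    claude_code_key_creator_not_member)
      echo "the key's creator is no longer a member" ;;
    organization_on_hold)
      echo "see appeal_url, if present" ;;
    *)
      # No recognized code: fall back to the general HTTP errors.
      echo "see the general HTTP errors" ;;
  esac
}
```

The `sed` extraction avoids extra dependencies; a JSON parser, such as `jq -r '.error.details.error_code'`, is more robust in production.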

### Example

```bash
curl https://api.anthropic.com/v1/files \
    -H 'Content-Type: multipart/form-data' \
    -H 'anthropic-version: 2026-10-21' \
    -H "Authorization: Bearer $ANTHROPIC_API_KEY" \
    -F 'file=@/path/to/file'
```

#### Response (200)

```json
{
  "id": "file_011CNha8iCJcU1wXNR6q4V8w",
  "created_at": "2025-04-15T18:37:24.100435Z",
  "filename": "document.pdf",
  "mime_type": "application/pdf",
  "size_bytes": 102400,
  "type": "file",
  "downloadable": false,
  "expires_at": "2025-05-15T18:37:24.100435Z",
  "scope": {
    "id": "id",
    "type": "session"
  }
}
```

### Example (Claude Platform on AWS)

```bash
curl https://aws-external-anthropic.$AWS_REGION.api.aws/v1/files \
    -H 'Content-Type: multipart/form-data' \
    -H 'anthropic-version: 2026-10-21' \
    -H "Authorization: Bearer $ANTHROPIC_AWS_API_KEY" \
    -H "anthropic-workspace-id: $ANTHROPIC_AWS_WORKSPACE_ID" \
    -F 'file=@/path/to/file'
```

### Example (Google Cloud, Anthropic managed)

```bash
curl https://claude.googleapis.com/v1/projects/$ANTHROPIC_GOOGLE_CLOUD_PROJECT/locations/global/workspaces/$ANTHROPIC_GOOGLE_CLOUD_WORKSPACE_ID/invoke/v1/files \
    -H 'Content-Type: multipart/form-data' \
    -H 'anthropic-version: 2026-10-21' \
    -H "Authorization: Bearer $(gcloud auth application-default print-access-token)" \
    -F 'file=@/path/to/file'
```

### Example (Microsoft Foundry)

```bash
curl https://$ANTHROPIC_FOUNDRY_RESOURCE.services.ai.azure.com/anthropic/v1/files \
    -H 'Content-Type: multipart/form-data' \
    -H 'anthropic-version: 2026-10-21' \
    -H "api-key: $ANTHROPIC_FOUNDRY_API_KEY" \
    -F 'file=@/path/to/file'
```

## List Files

**GET** `/v1/files`

Returns a paginated list of file metadata, optionally filtered by ID or scope.

### Query parameters

- `"ids[]": optional array of string`

  Restrict the result set to Files whose `id` is in this list. Accepts at most 100 entries after de-duplication. Mutually exclusive with `page` and `limit`. When supplied, the response is always a single page (`next_page` is null). IDs that do not resolve to a visible File, including deleted Files, are silently omitted.

- `limit: optional number`

  Number of items to return per page.

  Defaults to `20`. Ranges from `1` to `1000`.

  default: 20, minimum: 1, maximum: 1000

- `page: optional string`

  Opaque page cursor returned in a prior list response's `next_page`. Prefixed `page_`.

- `scope_id: optional string`

  Filter by scope ID. Only returns files associated with the specified scope (e.g., a session ID).
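
A minimal sketch of a lookup by `ids[]` that respects the 100-entry limit. The function name `get_files_by_id` is hypothetical, and the sketch assumes the array is encoded by repeating the parameter once per ID and that IDs contain no whitespace or glob characters.

```bash
# get_files_by_id is a hypothetical helper name.
# Usage: get_files_by_id FILE_ID [FILE_ID...]
get_files_by_id() {
  local ids id count

  # The limit of 100 applies after de-duplication.
  ids=$(printf '%s\n' "$@" | sort -u)
  count=$(printf '%s\n' "$ids" | wc -l)
  if [ "$#" -eq 0 ] || [ "$count" -gt 100 ]; then
    echo "pass between 1 and 100 unique IDs" >&2
    return 2
  fi

  # Assumption: one ids[] parameter per ID; %5B%5D is the URL-encoded "[]".
  set --
  for id in $ids; do
    set -- "$@" --data-urlencode "ids%5B%5D=$id"
  done

  # -G moves the data into the query string. page and limit are left out
  # because they are mutually exclusive with ids[].
  curl -sS -G https://api.anthropic.com/v1/files \
    -H 'anthropic-version: 2026-10-21' \
    -H "Authorization: Bearer $ANTHROPIC_API_KEY" \
    "$@"
}
```

Since unresolved IDs are omitted without an error, compare the returned IDs against the requested ones to detect missing Files.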

### Headers

- `"anthropic-version": optional string`

  The version of the Claude API you want to use.

  Read more about [versioning and our version history](https://platform.claude.com/docs/en/api/versioning?sdk=http).

- `"anthropic-beta": optional array of AnthropicBeta`

  Optional header to specify the beta version(s) you want to use.

  - `string`

  - `"computer-use-2024-10-22"`

  - `"computer-use-2025-01-24"`

  - `"output-128k-2025-02-19"`

  - `"mcp-client-2025-04-04"`

  - `"mcp-client-2025-11-20"`

  - `"dev-full-thinking-2025-05-14"`

  - `"interleaved-thinking-2025-05-14"`

  - `"code-execution-2025-05-22"`

  - `"context-1m-2025-08-07"`

  - `"context-management-2025-06-27"`

  - `"model-context-window-exceeded-2025-08-26"`

  - `"fast-mode-2026-02-01"`

  - `"output-300k-2026-03-24"`

  - `"user-profiles-2026-03-24"`

  - `"user-profiles-2026-08-18"`

  - `"user-profiles-2026-09-04"`

  - `"advisor-tool-2026-03-01"`

  - `"managed-agents-2026-04-01"`

  - `"dreaming-2026-04-21"`

  - `"thinking-token-count-2026-05-13"`

  - `"server-side-fallback-2026-06-01"`

  - `"server-side-fallback-2026-07-01"`

  - `"fallback-credit-2026-06-01"`

  - `"fallback-credit-2026-07-01"`

  - `"agent-memory-2026-07-22"`

  - `"mid-conversation-tool-changes-2026-07-01"`

  - `"compact-2026-01-12"`

  - `"computer-use-2025-11-24"`

  - `"mcp-tunnels-2026-06-22"`

  - `"structured-outputs-2025-11-13"`

  - `"task-budgets-2026-03-13"`

  - `"thinking-display-updates-2026-08-18"`

  - `"mid-conversation-output-config-2026-07-01"`

  - `"thinking-binding-controls-2026-08-01"`

  - `"mid-conversation-system-clear-at-2026-08-21"`

  - `"compact-2026-09-04"`

  - `"inline-tools-2026-09-15"`

  - `"mcp-client-2026-09-15"`

  - `"ce-plugins-2026-09-01"`

  - `"spend-limit-reads-2026-09-26"`

  - `"telemetry-destinations-2026-08-11"`

  - `"webhooks-2026-10-07"`

  - `"admin-user-sign-out-2026-10-08"`

  - `"message-threads-2026-08-12"`

  - `"analytics-usage-cost-2026-08-24"`

  - `"experimental-claude-tag-2026-10-21"`

  - `"admin-ip-allowlist-2026-10-22"`

  - `"ce-claude-code-managed-settings-2026-10-06"`

  - `"ce-connectors-2026-09-16"`

  - `"ce-project-tags-2026-10-09"`

  - `"efs-2026-10-01"`

  - `"google-managed-data-controls-2026-09-01"`

  - `"mcp-client-2026-11-21"`

  - `"platform-efs-attestation-2026-11-05"`

  - `"resumption-2026-10-08"`

  - `"thinking-display-titles-2026-12-01"`

  - `"user-profiles-billing-2026-10-01"`

- `"anthropic-workspace-id": optional string`

  Optional header to select the Workspace for this request. The value is a Workspace ID (for example, `wrkspc_011CZkZaBF1tNoB5wlCeusgy`).

  Only needed for credentials that can act on more than one Workspace. A credential that belongs to a specific Workspace may omit it; if sent, it must match that Workspace.

### Returns

- `data: array of BetaFileMetadata`

  List of file metadata objects.

  - `type: "file"`

    Object type.

    For files, this is always `"file"`.

  - `id: string`

    Unique object identifier.

    The format and length of IDs may change over time.

  - `created_at: string`

    RFC 3339 datetime string representing when the file was created.

    format: date-time

  - `filename: string`

    Original filename of the uploaded file.

    minLength: 1, maxLength: 500

  - `mime_type: string`

    MIME type of the file.

    minLength: 1, maxLength: 255

  - `size_bytes: number`

    Size of the file in bytes.

    minimum: 0

  - `downloadable: optional boolean`

    Whether the file can be downloaded.

    default: false

  - `expires_at: optional string or null`

    RFC 3339 datetime string representing when the file will expire and become unavailable for download. Null if the file does not expire. For files uploaded with `expires_in_seconds`, this is the upload time plus that value.

    format: date-time

  - `scope: optional BetaFileScope or null`

    The scope of this file, indicating the context in which it was created (e.g., a session).

    - `type: "session"`

      The type of scope (e.g., `"session"`).

    - `id: string`

      The ID of the scoping resource (e.g., the session ID).

- `next_page: optional string or null`

  Opaque cursor for the next page. Supply as `?page=` to fetch the next page; null when there are no more results.
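
Cursor pagination with `next_page` can be sketched as a loop that feeds each cursor back as `page` until it is null. The function name `list_all_files` is hypothetical, and the `sed` extraction assumes the cursor contains no double quotes.

```bash
# list_all_files is a hypothetical helper name.
# Prints the JSON body of every page, one after another.
list_all_files() {
  local cursor="" body
  while :; do
    # The first request carries no cursor.
    if [ -n "$cursor" ]; then
      set -- --data-urlencode "page=$cursor"
    else
      set --
    fi

    # --fail makes curl exit non-zero on HTTP errors, which ends the loop.
    body=$(curl -sS --fail -G https://api.anthropic.com/v1/files \
      -H 'anthropic-version: 2026-10-21' \
      -H "Authorization: Bearer $ANTHROPIC_API_KEY" \
      --data-urlencode 'limit=1000' \
      "$@") || return 1
    printf '%s\n' "$body"

    # Assumption: the cursor has no double quotes. A null value does not match.
    cursor=$(printf '%s\n' "$body" |
      sed -n 's/.*"next_page" *: *"\([^"]*\)".*/\1/p')
    [ -n "$cursor" ] || break
  done
}
```

With `jq` installed, `list_all_files | jq -r '.data[].id'` prints one file ID per line.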

### Errors

Any method can also return the general [HTTP errors](https://platform.claude.com/docs/en/api/errors?sdk=http).

Each code below is the value of `error.details.error_code` in the response body.

- `claude_code_key_creator_not_member` (HTTP status 400)

  The API key belongs to the Claude Code workspace, and the user who created it is no longer a member of the organization or of that workspace.

- `cmek_key_disabled` (HTTP status 400)

  The workspace's customer-managed encryption key is disabled or revoked. Re-enable the key, then retry.

- `cmek_key_network_blocked` (HTTP status 400)

  The key management service's network access controls blocked the request to the workspace's customer-managed encryption key. The key itself may be healthy.

- `organization_on_hold` (HTTP status 400)

  Anthropic has disabled the organization for trust and safety reasons. An organization disabled for any other reason, such as billing, does not get this code. `appeal_url`, when present, is where the organization can appeal.

### Example

```bash
curl https://api.anthropic.com/v1/files \
    -H 'anthropic-version: 2026-10-21' \
    -H "Authorization: Bearer $ANTHROPIC_API_KEY"
```

#### Response (200)

```json
{
  "data": [
    {
      "id": "file_011CNha8iCJcU1wXNR6q4V8w",
      "created_at": "2025-04-15T18:37:24.100435Z",
      "filename": "document.pdf",
      "mime_type": "application/pdf",
      "size_bytes": 102400,
      "type": "file",
      "downloadable": false,
      "expires_at": "2025-05-15T18:37:24.100435Z",
      "scope": {
        "id": "id",
        "type": "session"
      }
    }
  ],
  "next_page": "next_page"
}
```

### Example (Claude Platform on AWS)

```bash
curl https://aws-external-anthropic.$AWS_REGION.api.aws/v1/files \
    -H 'anthropic-version: 2026-10-21' \
    --aws-sigv4 "aws:amz:$AWS_REGION:aws-external-anthropic" \
    --user "$AWS_ACCESS_KEY_ID:$AWS_SECRET_ACCESS_KEY" \
    -H "x-amz-security-token: $AWS_SESSION_TOKEN" \
    -H "anthropic-workspace-id: $ANTHROPIC_AWS_WORKSPACE_ID"
```

### Example (Google Cloud, Anthropic managed)

```bash
curl https://claude.googleapis.com/v1/projects/$ANTHROPIC_GOOGLE_CLOUD_PROJECT/locations/global/workspaces/$ANTHROPIC_GOOGLE_CLOUD_WORKSPACE_ID/invoke/v1/files \
    -H 'anthropic-version: 2026-10-21' \
    -H "Authorization: Bearer $(gcloud auth application-default print-access-token)"
```

### Example (Microsoft Foundry)

```bash
curl https://$ANTHROPIC_FOUNDRY_RESOURCE.services.ai.azure.com/anthropic/v1/files \
    -H 'anthropic-version: 2026-10-21' \
    -H "api-key: $ANTHROPIC_FOUNDRY_API_KEY"
```

## Download File

**GET** `/v1/files/{file_id}/content`

Downloads the contents of a file. The file must have `downloadable: true` and must not have expired.

### Path parameters

- `file_id: string`

  ID of the File.

### Headers

- `"anthropic-version": optional string`

  The version of the Claude API you want to use.

  Read more about [versioning and our version history](https://platform.claude.com/docs/en/api/versioning?sdk=http).

- `"anthropic-beta": optional array of AnthropicBeta`

  Optional header to specify the beta version(s) you want to use.

  - `string`

  - `"computer-use-2024-10-22"`

  - `"computer-use-2025-01-24"`

  - `"output-128k-2025-02-19"`

  - `"mcp-client-2025-04-04"`

  - `"mcp-client-2025-11-20"`

  - `"dev-full-thinking-2025-05-14"`

  - `"interleaved-thinking-2025-05-14"`

  - `"code-execution-2025-05-22"`

  - `"context-1m-2025-08-07"`

  - `"context-management-2025-06-27"`

  - `"model-context-window-exceeded-2025-08-26"`

  - `"fast-mode-2026-02-01"`

  - `"output-300k-2026-03-24"`

  - `"user-profiles-2026-03-24"`

  - `"user-profiles-2026-08-18"`

  - `"user-profiles-2026-09-04"`

  - `"advisor-tool-2026-03-01"`

  - `"managed-agents-2026-04-01"`

  - `"dreaming-2026-04-21"`

  - `"thinking-token-count-2026-05-13"`

  - `"server-side-fallback-2026-06-01"`

  - `"server-side-fallback-2026-07-01"`

  - `"fallback-credit-2026-06-01"`

  - `"fallback-credit-2026-07-01"`

  - `"agent-memory-2026-07-22"`

  - `"mid-conversation-tool-changes-2026-07-01"`

  - `"compact-2026-01-12"`

  - `"computer-use-2025-11-24"`

  - `"mcp-tunnels-2026-06-22"`

  - `"structured-outputs-2025-11-13"`

  - `"task-budgets-2026-03-13"`

  - `"thinking-display-updates-2026-08-18"`

  - `"mid-conversation-output-config-2026-07-01"`

  - `"thinking-binding-controls-2026-08-01"`

  - `"mid-conversation-system-clear-at-2026-08-21"`

  - `"compact-2026-09-04"`

  - `"inline-tools-2026-09-15"`

  - `"mcp-client-2026-09-15"`

  - `"ce-plugins-2026-09-01"`

  - `"spend-limit-reads-2026-09-26"`

  - `"telemetry-destinations-2026-08-11"`

  - `"webhooks-2026-10-07"`

  - `"admin-user-sign-out-2026-10-08"`

  - `"message-threads-2026-08-12"`

  - `"analytics-usage-cost-2026-08-24"`

  - `"experimental-claude-tag-2026-10-21"`

  - `"admin-ip-allowlist-2026-10-22"`

  - `"ce-claude-code-managed-settings-2026-10-06"`

  - `"ce-connectors-2026-09-16"`

  - `"ce-project-tags-2026-10-09"`

  - `"efs-2026-10-01"`

  - `"google-managed-data-controls-2026-09-01"`

  - `"mcp-client-2026-11-21"`

  - `"platform-efs-attestation-2026-11-05"`

  - `"resumption-2026-10-08"`

  - `"thinking-display-titles-2026-12-01"`

  - `"user-profiles-billing-2026-10-01"`

- `"anthropic-workspace-id": optional string`

  Optional header to select the Workspace for this request. The value is a Workspace ID (for example, `wrkspc_011CZkZaBF1tNoB5wlCeusgy`).

  Only needed for credentials that can act on more than one Workspace. A credential that belongs to a specific Workspace may omit it; if sent, it must match that Workspace.

### Errors

Any method can also return the general [HTTP errors](https://platform.claude.com/docs/en/api/errors?sdk=http).

Each code below is the value of `error.details.error_code` in the response body.

- `claude_code_key_creator_not_member` (HTTP status 400)

  The API key belongs to the Claude Code workspace, and the user who created it is no longer a member of the organization or of that workspace.

- `cmek_key_disabled` (HTTP status 400)

  The workspace's customer-managed encryption key is disabled or revoked. Re-enable the key, then retry.

- `cmek_key_network_blocked` (HTTP status 400)

  The key management service's network access controls blocked the request to the workspace's customer-managed encryption key. The key itself may be healthy.

- `file_not_downloadable` (HTTP status 400)

  The file has `downloadable: false`. Only files generated by a tool, such as the code execution tool, can be downloaded.

- `organization_on_hold` (HTTP status 400)

  Anthropic has disabled the organization for trust and safety reasons. An organization disabled for any other reason, such as billing, does not get this code. `appeal_url`, when present, is where the organization can appeal.

- `file_expired` (HTTP status 404)

  The file's `expires_at` has passed, so its content is no longer available.
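
An error response also has a body, so writing it straight to the destination could leave JSON where file content was expected. This sketch stages the response in a temporary file first. The function name `download_file` is hypothetical, and it assumes a successful download returns HTTP status 200.

```bash
# download_file is a hypothetical helper name.
# Usage: download_file FILE_ID DESTINATION
download_file() {
  local file_id="$1" dest="$2" tmp http_code code
  tmp=$(mktemp) || return 1

  # --output stores the body; --write-out prints the status code to stdout.
  http_code=$(curl -sS "https://api.anthropic.com/v1/files/$file_id/content" \
    -H 'anthropic-version: 2026-10-21' \
    -H "Authorization: Bearer $ANTHROPIC_API_KEY" \
    --output "$tmp" --write-out '%{http_code}') || { rm -f "$tmp"; return 1; }

  # Assumption: success is reported as HTTP 200.
  if [ "$http_code" = 200 ]; then
    mv "$tmp" "$dest"
    return
  fi

  # Otherwise report the error code, if any, and discard the body.
  code=$(sed -n 's/.*"error_code" *: *"\([^"]*\)".*/\1/p' "$tmp" | head -n 1)
  rm -f "$tmp"
  case "$code" in
    file_not_downloadable) echo "only tool-generated files can be downloaded" >&2 ;;
    file_expired)          echo "the file's expires_at has passed" >&2 ;;
    *)                     echo "HTTP $http_code ${code:-unknown}" >&2 ;;
  esac
  return 1
}
```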

### Example

```bash
curl https://api.anthropic.com/v1/files/$FILE_ID/content \
    -H 'anthropic-version: 2026-10-21' \
    -H "Authorization: Bearer $ANTHROPIC_API_KEY" \
    --output /path/to/output
```

### Example (Claude Platform on AWS)

```bash
curl https://aws-external-anthropic.$AWS_REGION.api.aws/v1/files/$FILE_ID/content \
    -H 'anthropic-version: 2026-10-21' \
    --aws-sigv4 "aws:amz:$AWS_REGION:aws-external-anthropic" \
    --user "$AWS_ACCESS_KEY_ID:$AWS_SECRET_ACCESS_KEY" \
    -H "x-amz-security-token: $AWS_SESSION_TOKEN" \
    -H "anthropic-workspace-id: $ANTHROPIC_AWS_WORKSPACE_ID" \
    --output /path/to/output
```

### Example (Google Cloud, Anthropic managed)

```bash
curl https://claude.googleapis.com/v1/projects/$ANTHROPIC_GOOGLE_CLOUD_PROJECT/locations/global/workspaces/$ANTHROPIC_GOOGLE_CLOUD_WORKSPACE_ID/invoke/v1/files/$FILE_ID/content \
    -H 'anthropic-version: 2026-10-21' \
    -H "Authorization: Bearer $(gcloud auth application-default print-access-token)" \
    --output /path/to/output
```

### Example (Microsoft Foundry)

```bash
curl https://$ANTHROPIC_FOUNDRY_RESOURCE.services.ai.azure.com/anthropic/v1/files/$FILE_ID/content \
    -H 'anthropic-version: 2026-10-21' \
    -H "api-key: $ANTHROPIC_FOUNDRY_API_KEY" \
    --output /path/to/output
```

## Get File Metadata

**GET** `/v1/files/{file_id}`

Returns the metadata for a single file.

### Path parameters

- `file_id: string`

  ID of the File.

### Headers

- `"anthropic-version": optional string`

  The version of the Claude API you want to use.

  Read more about [versioning and our version history](https://platform.claude.com/docs/en/api/versioning?sdk=http).

- `"anthropic-beta": optional array of AnthropicBeta`

  Optional header to specify the beta version(s) you want to use.

  - `string`

  - `"computer-use-2024-10-22"`

  - `"computer-use-2025-01-24"`

  - `"output-128k-2025-02-19"`

  - `"mcp-client-2025-04-04"`

  - `"mcp-client-2025-11-20"`

  - `"dev-full-thinking-2025-05-14"`

  - `"interleaved-thinking-2025-05-14"`

  - `"code-execution-2025-05-22"`

  - `"context-1m-2025-08-07"`

  - `"context-management-2025-06-27"`

  - `"model-context-window-exceeded-2025-08-26"`

  - `"fast-mode-2026-02-01"`

  - `"output-300k-2026-03-24"`

  - `"user-profiles-2026-03-24"`

  - `"user-profiles-2026-08-18"`

  - `"user-profiles-2026-09-04"`

  - `"advisor-tool-2026-03-01"`

  - `"managed-agents-2026-04-01"`

  - `"dreaming-2026-04-21"`

  - `"thinking-token-count-2026-05-13"`

  - `"server-side-fallback-2026-06-01"`

  - `"server-side-fallback-2026-07-01"`

  - `"fallback-credit-2026-06-01"`

  - `"fallback-credit-2026-07-01"`

  - `"agent-memory-2026-07-22"`

  - `"mid-conversation-tool-changes-2026-07-01"`

  - `"compact-2026-01-12"`

  - `"computer-use-2025-11-24"`

  - `"mcp-tunnels-2026-06-22"`

  - `"structured-outputs-2025-11-13"`

  - `"task-budgets-2026-03-13"`

  - `"thinking-display-updates-2026-08-18"`

  - `"mid-conversation-output-config-2026-07-01"`

  - `"thinking-binding-controls-2026-08-01"`

  - `"mid-conversation-system-clear-at-2026-08-21"`

  - `"compact-2026-09-04"`

  - `"inline-tools-2026-09-15"`

  - `"mcp-client-2026-09-15"`

  - `"ce-plugins-2026-09-01"`

  - `"spend-limit-reads-2026-09-26"`

  - `"telemetry-destinations-2026-08-11"`

  - `"webhooks-2026-10-07"`

  - `"admin-user-sign-out-2026-10-08"`

  - `"message-threads-2026-08-12"`

  - `"analytics-usage-cost-2026-08-24"`

  - `"experimental-claude-tag-2026-10-21"`

  - `"admin-ip-allowlist-2026-10-22"`

  - `"ce-claude-code-managed-settings-2026-10-06"`

  - `"ce-connectors-2026-09-16"`

  - `"ce-project-tags-2026-10-09"`

  - `"efs-2026-10-01"`

  - `"google-managed-data-controls-2026-09-01"`

  - `"mcp-client-2026-11-21"`

  - `"platform-efs-attestation-2026-11-05"`

  - `"resumption-2026-10-08"`

  - `"thinking-display-titles-2026-12-01"`

  - `"user-profiles-billing-2026-10-01"`

- `"anthropic-workspace-id": optional string`

  Optional header to select the Workspace for this request. The value is a Workspace ID (for example, `wrkspc_011CZkZaBF1tNoB5wlCeusgy`).

  Only needed for credentials that can act on more than one Workspace. A credential that belongs to a specific Workspace may omit it; if sent, it must match that Workspace.

### Returns

- `BetaFileMetadata object`

  - `type: "file"`

    Object type.

    For files, this is always `"file"`.

  - `id: string`

    Unique object identifier.

    The format and length of IDs may change over time.

  - `created_at: string`

    RFC 3339 datetime string representing when the file was created.

    format: date-time

  - `filename: string`

    Original filename of the uploaded file.

    minLength: 1, maxLength: 500

  - `mime_type: string`

    MIME type of the file.

    minLength: 1, maxLength: 255

  - `size_bytes: number`

    Size of the file in bytes.

    minimum: 0

  - `downloadable: optional boolean`

    Whether the file can be downloaded.

    default: false

  - `expires_at: optional string or null`

    RFC 3339 datetime string representing when the file will expire and become unavailable for download. Null if the file does not expire. For files uploaded with `expires_in_seconds`, this is the upload time plus that value.

    format: date-time

  - `scope: optional BetaFileScope or null`

    The scope of this file, indicating the context in which it was created (e.g., a session).

    - `type: "session"`

      The type of scope (e.g., `"session"`).

    - `id: string`

      The ID of the scoping resource (e.g., the session ID).
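
The `downloadable` and `expires_at` fields together suggest whether a download is likely to succeed. The sketch below checks both; `can_download` is a hypothetical name, and it assumes `expires_at` is always in UTC with a `Z` suffix, as in the sample responses, so that timestamps compare correctly as strings.

```bash
# can_download is a hypothetical helper name.
# Exit status: 0 = downloadable, 1 = not downloadable or expired, 2 = request failed.
can_download() {
  local meta expires now
  meta=$(curl -sS --fail "https://api.anthropic.com/v1/files/$1" \
    -H 'anthropic-version: 2026-10-21' \
    -H "Authorization: Bearer $ANTHROPIC_API_KEY") || return 2

  # downloadable defaults to false, so only an explicit true passes.
  printf '%s\n' "$meta" | grep -q '"downloadable" *: *true' || return 1

  # A null or absent expires_at does not match, meaning no expiry.
  expires=$(printf '%s\n' "$meta" |
    sed -n 's/.*"expires_at" *: *"\([^"]*\)".*/\1/p')
  [ -n "$expires" ] || return 0

  # Assumption: expires_at is UTC, so string order follows time order.
  now=$(date -u +%Y-%m-%dT%H:%M:%SZ)
  [ "$expires" \> "$now" ]
}
```

The check depends on the local clock, so a caller should still handle `file_expired` from the download request.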

### Errors

Any method can also return the general [HTTP errors](https://platform.claude.com/docs/en/api/errors?sdk=http).

Each code below is the value of `error.details.error_code` in the response body.

- `claude_code_key_creator_not_member` (HTTP status 400)

  The API key belongs to the Claude Code workspace, and the user who created it is no longer a member of the organization or of that workspace.

- `cmek_key_disabled` (HTTP status 400)

  The workspace's customer-managed encryption key is disabled or revoked. Re-enable the key, then retry.

- `cmek_key_network_blocked` (HTTP status 400)

  The key management service's network access controls blocked the request to the workspace's customer-managed encryption key. The key itself may be healthy.

- `organization_on_hold` (HTTP status 400)

  Anthropic has disabled the organization for trust and safety reasons. An organization disabled for any other reason, such as billing, does not get this code. `appeal_url`, when present, is where the organization can appeal.

### Example

```bash
curl https://api.anthropic.com/v1/files/$FILE_ID \
    -H 'anthropic-version: 2026-10-21' \
    -H "Authorization: Bearer $ANTHROPIC_API_KEY"
```

#### Response (200)

```json
{
  "id": "file_011CNha8iCJcU1wXNR6q4V8w",
  "created_at": "2025-04-15T18:37:24.100435Z",
  "filename": "document.pdf",
  "mime_type": "application/pdf",
  "size_bytes": 102400,
  "type": "file",
  "downloadable": false,
  "expires_at": "2025-05-15T18:37:24.100435Z",
  "scope": {
    "id": "id",
    "type": "session"
  }
}
```

### Example (Claude Platform on AWS)

```bash
curl https://aws-external-anthropic.$AWS_REGION.api.aws/v1/files/$FILE_ID \
    -H 'anthropic-version: 2026-10-21' \
    --aws-sigv4 "aws:amz:$AWS_REGION:aws-external-anthropic" \
    --user "$AWS_ACCESS_KEY_ID:$AWS_SECRET_ACCESS_KEY" \
    -H "x-amz-security-token: $AWS_SESSION_TOKEN" \
    -H "anthropic-workspace-id: $ANTHROPIC_AWS_WORKSPACE_ID"
```

### Example (Google Cloud, Anthropic managed)

```bash
curl https://claude.googleapis.com/v1/projects/$ANTHROPIC_GOOGLE_CLOUD_PROJECT/locations/global/workspaces/$ANTHROPIC_GOOGLE_CLOUD_WORKSPACE_ID/invoke/v1/files/$FILE_ID \
    -H 'anthropic-version: 2026-10-21' \
    -H "Authorization: Bearer $(gcloud auth application-default print-access-token)"
```

### Example (Microsoft Foundry)

```bash
curl https://$ANTHROPIC_FOUNDRY_RESOURCE.services.ai.azure.com/anthropic/v1/files/$FILE_ID \
    -H 'anthropic-version: 2026-10-21' \
    -H "api-key: $ANTHROPIC_FOUNDRY_API_KEY"
```

## Delete File

**DELETE** `/v1/files/{file_id}`

Deletes a file and returns the ID of the deleted file.

### Path parameters

- `file_id: string`

  ID of the File.

### Headers

- `"anthropic-version": optional string`

  The version of the Claude API you want to use.

  Read more about [versioning and our version history](https://platform.claude.com/docs/en/api/versioning?sdk=http).

- `"anthropic-beta": optional array of AnthropicBeta`

  Optional header to specify the beta version(s) you want to use.

  - `string`

  - `"computer-use-2024-10-22"`

  - `"computer-use-2025-01-24"`

  - `"output-128k-2025-02-19"`

  - `"mcp-client-2025-04-04"`

  - `"mcp-client-2025-11-20"`

  - `"dev-full-thinking-2025-05-14"`

  - `"interleaved-thinking-2025-05-14"`

  - `"code-execution-2025-05-22"`

  - `"context-1m-2025-08-07"`

  - `"context-management-2025-06-27"`

  - `"model-context-window-exceeded-2025-08-26"`

  - `"fast-mode-2026-02-01"`

  - `"output-300k-2026-03-24"`

  - `"user-profiles-2026-03-24"`

  - `"user-profiles-2026-08-18"`

  - `"user-profiles-2026-09-04"`

  - `"advisor-tool-2026-03-01"`

  - `"managed-agents-2026-04-01"`

  - `"dreaming-2026-04-21"`

  - `"thinking-token-count-2026-05-13"`

  - `"server-side-fallback-2026-06-01"`

  - `"server-side-fallback-2026-07-01"`

  - `"fallback-credit-2026-06-01"`

  - `"fallback-credit-2026-07-01"`

  - `"agent-memory-2026-07-22"`

  - `"mid-conversation-tool-changes-2026-07-01"`

  - `"compact-2026-01-12"`

  - `"computer-use-2025-11-24"`

  - `"mcp-tunnels-2026-06-22"`

  - `"structured-outputs-2025-11-13"`

  - `"task-budgets-2026-03-13"`

  - `"thinking-display-updates-2026-08-18"`

  - `"mid-conversation-output-config-2026-07-01"`

  - `"thinking-binding-controls-2026-08-01"`

  - `"mid-conversation-system-clear-at-2026-08-21"`

  - `"compact-2026-09-04"`

  - `"inline-tools-2026-09-15"`

  - `"mcp-client-2026-09-15"`

  - `"ce-plugins-2026-09-01"`

  - `"spend-limit-reads-2026-09-26"`

  - `"telemetry-destinations-2026-08-11"`

  - `"webhooks-2026-10-07"`

  - `"admin-user-sign-out-2026-10-08"`

  - `"message-threads-2026-08-12"`

  - `"analytics-usage-cost-2026-08-24"`

  - `"experimental-claude-tag-2026-10-21"`

  - `"admin-ip-allowlist-2026-10-22"`

  - `"ce-claude-code-managed-settings-2026-10-06"`

  - `"ce-connectors-2026-09-16"`

  - `"ce-project-tags-2026-10-09"`

  - `"efs-2026-10-01"`

  - `"google-managed-data-controls-2026-09-01"`

  - `"mcp-client-2026-11-21"`

  - `"platform-efs-attestation-2026-11-05"`

  - `"resumption-2026-10-08"`

  - `"thinking-display-titles-2026-12-01"`

  - `"user-profiles-billing-2026-10-01"`

- `"anthropic-workspace-id": optional string`

  Optional header to select the Workspace for this request. The value is a Workspace ID (for example, `wrkspc_011CZkZaBF1tNoB5wlCeusgy`).

  Only needed for credentials that can act on more than one Workspace. A credential that belongs to a specific Workspace may omit it; if sent, it must match that Workspace.

### Returns

- `BetaDeletedFile object`

  - `type: optional "file_deleted"`

    Deleted object type.

    For file deletion, this is always `"file_deleted"`.

    default: file_deleted

  - `id: string`

    ID of the deleted file.
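
Each request deletes one file, so removing several (for example, to recover from `storage_quota_exceeded`) takes a loop. A minimal sketch, where `delete_files` is a hypothetical name and success is judged by the HTTP status because the `type` field is optional:

```bash
# delete_files is a hypothetical helper name.
# Usage: delete_files FILE_ID [FILE_ID...]
delete_files() {
  local file_id failed=0
  for file_id in "$@"; do
    # --fail makes curl exit non-zero on HTTP status 400 or above.
    if curl -sS --fail -X DELETE "https://api.anthropic.com/v1/files/$file_id" \
      -H 'anthropic-version: 2026-10-21' \
      -H "Authorization: Bearer $ANTHROPIC_API_KEY" \
      --output /dev/null; then
      echo "deleted $file_id"
    else
      # Keep going so one failure does not block the remaining deletions.
      echo "failed to delete $file_id" >&2
      failed=$((failed + 1))
    fi
  done

  # Succeed only if every deletion succeeded.
  [ "$failed" -eq 0 ]
}
```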

### Errors

Any method can also return the general [HTTP errors](https://platform.claude.com/docs/en/api/errors?sdk=http).

Each code below is the value of `error.details.error_code` in the response body.

- `claude_code_key_creator_not_member` (HTTP status 400)

  The API key belongs to the Claude Code workspace, and the user who created it is no longer a member of the organization or of that workspace.

- `cmek_key_disabled` (HTTP status 400)

  The workspace's customer-managed encryption key is disabled or revoked. Re-enable the key, then retry.

- `cmek_key_network_blocked` (HTTP status 400)

  The key management service's network access controls blocked the request to the workspace's customer-managed encryption key. The key itself may be healthy.

- `organization_on_hold` (HTTP status 400)

  Anthropic has disabled the organization for trust and safety reasons. An organization disabled for any other reason, such as billing, does not get this code. `appeal_url`, when present, is where the organization can appeal.

### Example

```bash
curl https://api.anthropic.com/v1/files/$FILE_ID \
    -X DELETE \
    -H 'anthropic-version: 2026-10-21' \
    -H "Authorization: Bearer $ANTHROPIC_API_KEY"
```

#### Response (200)

```json
{
  "id": "file_011CNha8iCJcU1wXNR6q4V8w",
  "type": "file_deleted"
}
```

### Example (Claude Platform on AWS)

```bash
curl https://aws-external-anthropic.$AWS_REGION.api.aws/v1/files/$FILE_ID \
    -X DELETE \
    -H 'anthropic-version: 2026-10-21' \
    --aws-sigv4 "aws:amz:$AWS_REGION:aws-external-anthropic" \
    --user "$AWS_ACCESS_KEY_ID:$AWS_SECRET_ACCESS_KEY" \
    -H "x-amz-security-token: $AWS_SESSION_TOKEN" \
    -H "anthropic-workspace-id: $ANTHROPIC_AWS_WORKSPACE_ID"
```

### Example (Google Cloud, Anthropic managed)

```bash
curl https://claude.googleapis.com/v1/projects/$ANTHROPIC_GOOGLE_CLOUD_PROJECT/locations/global/workspaces/$ANTHROPIC_GOOGLE_CLOUD_WORKSPACE_ID/invoke/v1/files/$FILE_ID \
    -X DELETE \
    -H 'anthropic-version: 2026-10-21' \
    -H "Authorization: Bearer $(gcloud auth application-default print-access-token)"
```

### Example (Microsoft Foundry)

```bash
curl https://$ANTHROPIC_FOUNDRY_RESOURCE.services.ai.azure.com/anthropic/v1/files/$FILE_ID \
    -X DELETE \
    -H 'anthropic-version: 2026-10-21' \
    -H "api-key: $ANTHROPIC_FOUNDRY_API_KEY"
```

## Domain types

### Beta Deleted File

- `BetaDeletedFile object`

  - `type: optional "file_deleted"`

    Deleted object type.

    For file deletion, this is always `"file_deleted"`.

    default: file_deleted

  - `id: string`

    ID of the deleted file.

### Beta File Metadata

- `BetaFileMetadata object`

  - `type: "file"`

    Object type.

    For files, this is always `"file"`.

  - `id: string`

    Unique object identifier.

    The format and length of IDs may change over time.

  - `created_at: string`

    RFC 3339 datetime string representing when the file was created.

    format: date-time

  - `filename: string`

    Original filename of the uploaded file.

    minLength: 1, maxLength: 500

  - `mime_type: string`

    MIME type of the file.

    minLength: 1, maxLength: 255

  - `size_bytes: number`

    Size of the file in bytes.

    minimum: 0

  - `downloadable: optional boolean`

    Whether the file can be downloaded.

    default: false

  - `expires_at: optional string or null`

    RFC 3339 datetime string representing when the file will expire and become unavailable for download. Null if the file does not expire. For files uploaded with `expires_in_seconds`, this is the upload time plus that value.

    format: date-time

  - `scope: optional BetaFileScope or null`

    The scope of this file, indicating the context in which it was created (e.g., a session).

    - `type: "session"`

      The type of scope (e.g., `"session"`).

    - `id: string`

      The ID of the scoping resource (e.g., the session ID).

### Beta File Scope

- `BetaFileScope object`

  - `type: "session"`

    The type of scope (e.g., `"session"`).

  - `id: string`

    The ID of the scoping resource (e.g., the session ID).