---
title: Get a Dream
url: https://platform.claude.com/docs/en/api/beta/dreams/retrieve
---

# Get a Dream

**GET** `/v1/dreams/{dream_id}`

Get a dream by ID to check its status, output memory store, and token usage.

Archived dreams are returned too.

See the [Dreams guide](https://platform.claude.com/docs/en/managed-agents/dreams?sdk=http#track-progress) for how to poll a dream and what each status means.

## Path parameters

- `dream_id: string`

  The ID of the dream to get (`drm_...`).
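
Dream, session, and memory store IDs each have their own prefix (`drm_`, `sesn_`, `memstore_`), so a quick prefix check can catch a mixed-up ID before a request is sent. This is a minimal sketch: `dream_url` is a hypothetical helper, and it assumes only that a dream ID starts with `drm_`.

```bash
# Hypothetical helper: print the request URL for a dream ID.
# Assumption: any ID with the drm_ prefix and at least one more character is plausible.
dream_url() {
  case "$1" in
    drm_?*)
      printf 'https://api.anthropic.com/v1/dreams/%s\n' "$1"
      ;;
    *)
      echo "not a dream ID: $1" >&2
      return 1
      ;;
  esac
}
```

The check only filters out obvious mistakes; it can't tell you whether the dream exists.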

## Headers

- `"anthropic-version": optional string`

  The version of the Claude API you want to use.

  See [API versioning](https://platform.claude.com/docs/en/api/versioning?sdk=http) for details and the version history.

- `"anthropic-beta": optional array of AnthropicBeta`

  This endpoint is in beta: although the header is typed as optional, requests must send `dreaming-2026-04-21` in it.

  - `string`

  - `"computer-use-2024-10-22"`

  - `"computer-use-2025-01-24"`

  - `"output-128k-2025-02-19"`

  - `"mcp-client-2025-04-04"`

  - `"mcp-client-2025-11-20"`

  - `"dev-full-thinking-2025-05-14"`

  - `"interleaved-thinking-2025-05-14"`

  - `"code-execution-2025-05-22"`

  - `"context-1m-2025-08-07"`

  - `"context-management-2025-06-27"`

  - `"model-context-window-exceeded-2025-08-26"`

  - `"fast-mode-2026-02-01"`

  - `"output-300k-2026-03-24"`

  - `"user-profiles-2026-03-24"`

  - `"user-profiles-2026-08-18"`

  - `"user-profiles-2026-09-04"`

  - `"advisor-tool-2026-03-01"`

  - `"managed-agents-2026-04-01"`

  - `"dreaming-2026-04-21"`

  - `"thinking-token-count-2026-05-13"`

  - `"server-side-fallback-2026-06-01"`

  - `"server-side-fallback-2026-07-01"`

  - `"fallback-credit-2026-06-01"`

  - `"fallback-credit-2026-07-01"`

  - `"agent-memory-2026-07-22"`

  - `"mid-conversation-tool-changes-2026-07-01"`

  - `"compact-2026-01-12"`

  - `"computer-use-2025-11-24"`

  - `"mcp-tunnels-2026-06-22"`

  - `"structured-outputs-2025-11-13"`

  - `"task-budgets-2026-03-13"`

  - `"thinking-display-updates-2026-08-18"`

  - `"mid-conversation-output-config-2026-07-01"`

  - `"thinking-binding-controls-2026-08-01"`

  - `"mid-conversation-system-clear-at-2026-08-21"`

  - `"compact-2026-09-04"`

  - `"inline-tools-2026-09-15"`

  - `"mcp-client-2026-09-15"`

  - `"ce-plugins-2026-09-01"`

  - `"spend-limit-reads-2026-09-26"`

  - `"telemetry-destinations-2026-08-11"`

  - `"webhooks-2026-10-07"`

  - `"admin-user-sign-out-2026-10-08"`

  - `"message-threads-2026-08-12"`

  - `"analytics-usage-cost-2026-08-24"`

  - `"experimental-claude-tag-2026-10-21"`

  - `"admin-ip-allowlist-2026-10-22"`

  - `"ce-claude-code-managed-settings-2026-10-06"`

  - `"ce-connectors-2026-09-16"`

  - `"ce-project-tags-2026-10-09"`

  - `"efs-2026-10-01"`

  - `"google-managed-data-controls-2026-09-01"`

  - `"mcp-client-2026-11-21"`

  - `"platform-efs-attestation-2026-11-05"`

  - `"resumption-2026-10-08"`

  - `"thinking-display-titles-2026-12-01"`

  - `"user-profiles-billing-2026-10-01"`

- `"anthropic-workspace-id": optional string`

  Optional header to select the Workspace for this request. The value is a Workspace ID (for example, `wrkspc_011CZkZaBF1tNoB5wlCeusgy`).

  This header is needed only for credentials that can act on more than one Workspace. A credential that belongs to a specific Workspace may omit it; if sent, it must match that Workspace.
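
The header rules above can be sketched as a small wrapper that always sends the beta header and adds `anthropic-workspace-id` only when a Workspace ID is given. The function name `get_dream_in_workspace` is hypothetical; the version value and `Authorization` header are copied from the curl example on this page.

```bash
# Hypothetical helper. Usage: get_dream_in_workspace DREAM_ID [WORKSPACE_ID]
# Assumes ANTHROPIC_API_KEY is set in the environment.
get_dream_in_workspace() {
  local dream_id="$1" workspace_id="${2:-}"

  # Reuse the positional parameters as the list of curl header arguments.
  set -- \
    -H 'anthropic-version: 2026-10-21' \
    -H 'anthropic-beta: dreaming-2026-04-21' \
    -H "Authorization: Bearer $ANTHROPIC_API_KEY"

  # Select a Workspace only when the caller passed one.
  if [ -n "$workspace_id" ]; then
    set -- "$@" -H "anthropic-workspace-id: $workspace_id"
  fi

  curl -sS "https://api.anthropic.com/v1/dreams/$dream_id" "$@"
}
```

With a credential that belongs to one Workspace, call `get_dream_in_workspace "$DREAM_ID"`; with a credential that can act on several, pass the Workspace ID as the second argument.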

## Returns

- `BetaDream object`

  An asynchronous job that reads a memory store and past sessions, then writes a reorganized version of that memory store.

  By default, the dream writes its result to a new memory store and doesn't change the input memory store. With `output_behavior` set to `update_existing`, it writes its result into the input memory store instead.

  The Dreams API is in research preview: the request and response shapes are volatile and may change without the deprecation period that applies to stable endpoints.

  See the [Dreams guide](https://platform.claude.com/docs/en/managed-agents/dreams?sdk=http#how-it-works) for what a dream reads and produces.

  - `type: "dream"`

  - `id: string`

    The unique ID of the dream (`drm_...`).

  - `archived_at: string or null`

    When the dream was archived, in RFC 3339 format, or `null` if it hasn't been archived.

    format: date-time

  - `created_at: string`

    When the dream was created, in RFC 3339 format.

    Lists of dreams are sorted by this time, newest first.

    format: date-time

  - `ended_at: string or null`

    When the dream reached `completed`, `failed`, or `canceled`, in RFC 3339 format, or `null` if it is still `pending` or `running`.

    format: date-time

  - `error: BetaDreamErrorObject or null`

    Why the dream failed, or `null` if `status` isn't `failed`.

    - `type: string`

      A code for why the dream failed, such as `timeout` or `internal_error`.

      The [Dreams guide](https://platform.claude.com/docs/en/managed-agents/dreams?sdk=http#errors) lists common error codes and when they occur.

    - `message: string`

      A human-readable explanation of why the dream failed.

  - `inputs: array of BetaDreamInput`

    The sources that the dream reads, as given in the request that created it.

    - `BetaDreamMemoryStoreInput object`

      The memory store that a dream reads, given as an entry in `inputs`.

      With `output_behavior` set to `update_existing`, the dream writes its result into this memory store. Otherwise, the dream doesn't change it.

      - `type: "memory_store"`

      - `memory_store_id: string`

        The ID of the memory store for the dream to read (`memstore_...`).

        The memory store must be in the same workspace as the dream and must not be archived.

        minLength: 1

    - `BetaDreamSessionsInput object`

      The sessions that a dream reads, given as an entry in `inputs`.

      - `type: "sessions"`

      - `session_ids: array of string`

        The IDs of the sessions whose transcripts the dream reads (`sesn_...`).

        The request that creates the dream must give 1 to 100 IDs, with no duplicates. Each session must be in the same workspace as the dream. Responses list the IDs in sorted order.

  - `instructions: string or null`

    The guidance given when the dream was created, or `null` if none was given.

  - `model: BetaDreamModelConfig`

    The model that runs the dream, as set in the request that created it.

    The dream uses this model for all of its work. The response always gives the model as an object, even if the request gave only a model ID.

    - `id: string`

      The ID of the model that runs the dream, as given in the request that created it.

      minLength: 1, maxLength: 256

    - `speed: optional "standard" or "fast"`

      How fast the model generates output for the dream. The value is always `standard`, even though the type also lists `fast`.

      - `"standard"`

      - `"fast"`

  - `output_behavior: BetaOutputBehavior`

    Where the dream writes its result, as set in the request that created it. If that request left out `output_behavior`, the dream uses the `create_new` behavior.

    - `BetaOutputBehaviorCreateNew object`

      Write the result to a new memory store that starts as a copy of the input memory store. This is the default.

      The new memory store is in the same workspace as the dream. The dream doesn't change the input memory store.

      - `type: "create_new"`

    - `BetaOutputBehaviorUpdateExisting object`

      Write the result into the input memory store instead of a new memory store.

      The credential must be allowed to write memory stores, or the request to create the dream returns a 403 error. If another `update_existing` dream on the same memory store hasn't fully stopped, that request returns a 409 error.

      - `type: "update_existing"`

      - `memory_store_id: string`

        The ID of the memory store for the dream to write its result to (`memstore_...`). It must be the memory store in the `memory_store` entry of `inputs`.

        minLength: 1

  - `outputs: array of BetaDreamOutput`

    A one-item array with the memory store that holds the dream's result, or an empty array until the dream records that memory store.

    The array is empty while the dream is `pending` and for a short time after it starts `running`. It can stay empty if the dream fails or is canceled before it records the memory store. The memory store holds the complete result only once `status` is `completed`.

    See the [Dreams guide](https://platform.claude.com/docs/en/managed-agents/dreams?sdk=http#use-the-output) for how to review and use the result.

    - `type: "memory_store"`

    - `memory_store_id: string`

      The ID of the memory store that the dream writes its result to (`memstore_...`).

      With `output_behavior` set to `create_new`, this is a new memory store. With `update_existing`, it is the input memory store.

  - `session_id: string or null`

    The ID of the session that runs the dream (`sesn_...`), or `null` if that session hasn't started.

    Stream that session's events to follow what the dream reads and writes.

    See the [Dreams guide](https://platform.claude.com/docs/en/managed-agents/dreams?sdk=http#watch-the-pipeline-run) for how to watch a running dream.

  - `status: BetaDreamStatus`

    Where the dream is in its lifecycle.

    `completed`, `failed`, and `canceled` are final: once a dream has one of these statuses, its status doesn't change again.

    See the [Dreams guide](https://platform.claude.com/docs/en/managed-agents/dreams?sdk=http#lifecycle) for what each status means.

    - `"pending"`

      The dream is waiting to start and hasn't read its inputs yet.

      `outputs` is empty and every `usage` count is zero.

    - `"running"`

      The dream is reading its inputs and writing its result.

      `usage` updates while the dream has this status.

    - `"completed"`

      The dream finished, and its output memory store holds the complete result.

    - `"failed"`

      The dream stopped with an error, which `error` describes.

      If `outputs` references a memory store, that memory store keeps what the dream wrote before it stopped.

    - `"canceled"`

      A cancel request stopped the dream before it reached `completed` or `failed`.

      If `outputs` references a memory store, that memory store keeps what the dream wrote. `usage` can keep changing after the cancel.

  - `usage: BetaDreamUsage`

    The dream's token counts. They stop changing once `status` is `completed` or `failed`, but they can keep changing after the dream is `canceled`.

    - `cache_creation_input_tokens: number`

      The dream's input tokens that were written to the prompt cache, counting both the 5-minute and 1-hour cache durations.

      format: int32

    - `cache_read_input_tokens: number`

      The dream's input tokens that were read from the prompt cache.

      format: int32

    - `input_tokens: number`

      The dream's input tokens that weren't read from or written to the prompt cache.

      format: int32

    - `output_tokens: number`

      The tokens that the model generated for the dream.

      format: int32
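
The rules for `status`, `outputs`, and `usage` can be sketched as three small helpers that take values already read from the response. All three function names, the printed messages, and the sample counts are hypothetical. The token total assumes the three input counts don't overlap, which follows from their descriptions above.

```bash
# Hypothetical helper. Usage: describe_output STATUS [OUTPUT_MEMORY_STORE_ID]
# Pass no store ID when outputs is an empty array.
describe_output() {
  local dream_status="$1" store_id="${2:-}"
  case "$dream_status" in
    pending|running)
      echo "in progress"
      ;;
    completed)
      echo "complete result in $store_id"
      ;;
    failed|canceled)
      # The store, if one was recorded, keeps only what was written so far.
      if [ -n "$store_id" ]; then
        echo "incomplete result in $store_id"
      else
        echo "no output recorded"
      fi
      ;;
    *)
      echo "unknown status: $dream_status" >&2
      return 1
      ;;
  esac
}

# Hypothetical helper: succeed only when the usage counts have stopped changing.
# canceled is a final status, but its usage can keep changing.
usage_is_final() {
  [ "$1" = completed ] || [ "$1" = failed ]
}

# Hypothetical helper. Usage: total_input_tokens CACHE_CREATION CACHE_READ INPUT
# Assumption: the three input counts don't overlap, so they can be added.
total_input_tokens() {
  echo $(($1 + $2 + $3))
}

# Made-up counts, for illustration only.
total_input_tokens 1200 3000 800  # prints 5000
```

A final `status` and final `usage` are separate questions: a `canceled` dream has the first but not necessarily the second.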

## Example

```bash
curl "https://api.anthropic.com/v1/dreams/$DREAM_ID" \
    -H 'anthropic-version: 2026-10-21' \
    -H 'anthropic-beta: dreaming-2026-04-21' \
    -H "Authorization: Bearer $ANTHROPIC_API_KEY"
```

### Response (200)

```json
{
  "id": "id",
  "archived_at": "2019-12-27T18:11:19.117Z",
  "created_at": "2019-12-27T18:11:19.117Z",
  "ended_at": "2019-12-27T18:11:19.117Z",
  "error": {
    "message": "message",
    "type": "type"
  },
  "inputs": [
    {
      "memory_store_id": "x",
      "type": "memory_store"
    }
  ],
  "instructions": "instructions",
  "model": {
    "id": "x",
    "speed": "standard"
  },
  "output_behavior": {
    "type": "create_new"
  },
  "outputs": [
    {
      "memory_store_id": "memory_store_id",
      "type": "memory_store"
    }
  ],
  "session_id": "session_id",
  "status": "pending",
  "type": "dream",
  "usage": {
    "cache_creation_input_tokens": 0,
    "cache_read_input_tokens": 0,
    "input_tokens": 0,
    "output_tokens": 0
  }
}
```
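
Because `completed`, `failed`, and `canceled` are final, one way to track a dream is to repeat this request until `status` takes one of those values. This is a minimal polling sketch: the function names, the 10-second interval, and the 60-attempt limit are assumptions, not values the API prescribes.

```bash
# Hypothetical helper: GET one dream. --fail makes curl exit non-zero on HTTP errors.
fetch_dream() {
  curl -sS --fail "https://api.anthropic.com/v1/dreams/$1" \
    -H 'anthropic-version: 2026-10-21' \
    -H 'anthropic-beta: dreaming-2026-04-21' \
    -H "Authorization: Bearer $ANTHROPIC_API_KEY"
}

# Hypothetical helper: read the response JSON on stdin and print its status value.
# Assumption: "status" is the only key with that name in the response.
read_status() {
  sed -n 's/.*"status"[[:space:]]*:[[:space:]]*"\([a-z_]*\)".*/\1/p'
}

# Hypothetical helper. Usage: wait_for_dream DREAM_ID [INTERVAL_SECONDS] [MAX_ATTEMPTS]
# Prints the final status. Returns 1 if a request fails, 2 if attempts run out.
wait_for_dream() {
  local dream_id="$1" interval="${2:-10}" max_attempts="${3:-60}"
  local attempt=1 body current

  while [ "$attempt" -le "$max_attempts" ]; do
    body=$(fetch_dream "$dream_id") || return 1
    current=$(printf '%s\n' "$body" | read_status)
    case "$current" in
      completed|failed|canceled)
        echo "$current"
        return 0
        ;;
    esac
    sleep "$interval"
    attempt=$((attempt + 1))
  done

  echo "dream $dream_id did not reach a final status" >&2
  return 2
}
```

Call it as `wait_for_dream "$DREAM_ID"`. The `sed` expression avoids extra dependencies; a JSON parser is a better fit if you need more than one field.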

## Example (Claude Platform on AWS)

```bash
curl "https://aws-external-anthropic.$AWS_REGION.api.aws/v1/dreams/$DREAM_ID" \
    -H 'anthropic-version: 2026-10-21' \
    -H 'anthropic-beta: dreaming-2026-04-21' \
    --aws-sigv4 "aws:amz:$AWS_REGION:aws-external-anthropic" \
    --user "$AWS_ACCESS_KEY_ID:$AWS_SECRET_ACCESS_KEY" \
    -H "x-amz-security-token: $AWS_SESSION_TOKEN" \
    -H "anthropic-workspace-id: $ANTHROPIC_AWS_WORKSPACE_ID"
```
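
AWS session tokens come with temporary credentials, so a script that also runs with long-term access keys may have no `AWS_SESSION_TOKEN` to send. This sketch wraps the same request and adds `x-amz-security-token` only when the token is set. The name `get_dream_aws` is hypothetical, and it assumes a curl build that supports `--aws-sigv4` (7.75.0 or later).

```bash
# Hypothetical helper. Usage: get_dream_aws DREAM_ID
# Assumes AWS_REGION, AWS_ACCESS_KEY_ID, AWS_SECRET_ACCESS_KEY, and
# ANTHROPIC_AWS_WORKSPACE_ID are set in the environment.
get_dream_aws() {
  local dream_id="$1"

  # Reuse the positional parameters as the list of curl arguments.
  set -- \
    -H 'anthropic-version: 2026-10-21' \
    -H 'anthropic-beta: dreaming-2026-04-21' \
    --aws-sigv4 "aws:amz:$AWS_REGION:aws-external-anthropic" \
    --user "$AWS_ACCESS_KEY_ID:$AWS_SECRET_ACCESS_KEY" \
    -H "anthropic-workspace-id: $ANTHROPIC_AWS_WORKSPACE_ID"

  # Send the session token only when temporary credentials provide one.
  if [ -n "${AWS_SESSION_TOKEN:-}" ]; then
    set -- "$@" -H "x-amz-security-token: $AWS_SESSION_TOKEN"
  fi

  curl -sS "https://aws-external-anthropic.$AWS_REGION.api.aws/v1/dreams/$dream_id" "$@"
}
```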

## Example (Google Cloud, Anthropic managed)

```bash
curl "https://claude.googleapis.com/v1/projects/$ANTHROPIC_GOOGLE_CLOUD_PROJECT/locations/global/workspaces/$ANTHROPIC_GOOGLE_CLOUD_WORKSPACE_ID/invoke/v1/dreams/$DREAM_ID" \
    -H 'anthropic-version: 2026-10-21' \
    -H 'anthropic-beta: dreaming-2026-04-21' \
    -H "Authorization: Bearer $(gcloud auth application-default print-access-token)"
```
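
Google Cloud access tokens are short-lived, so a script that checks a dream repeatedly may want to request a token on each call. This sketch wraps the same request and stops early if `gcloud` fails, rather than sending an empty bearer token. The name `get_dream_gcp` is hypothetical.

```bash
# Hypothetical helper. Usage: get_dream_gcp DREAM_ID
# Assumes ANTHROPIC_GOOGLE_CLOUD_PROJECT and ANTHROPIC_GOOGLE_CLOUD_WORKSPACE_ID are set.
get_dream_gcp() {
  local dream_id="$1" token base

  # Ask gcloud for a token on every call, and skip the request if that fails.
  token=$(gcloud auth application-default print-access-token) || return 1

  # Build the same URL as the one-off curl command, in two parts for readability.
  base="https://claude.googleapis.com/v1/projects/$ANTHROPIC_GOOGLE_CLOUD_PROJECT/locations/global"
  curl -sS "$base/workspaces/$ANTHROPIC_GOOGLE_CLOUD_WORKSPACE_ID/invoke/v1/dreams/$dream_id" \
    -H 'anthropic-version: 2026-10-21' \
    -H 'anthropic-beta: dreaming-2026-04-21' \
    -H "Authorization: Bearer $token"
}
```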