---
title: Get a Model
url: https://platform.claude.com/docs/en/api/beta/models/retrieve
---

# Get a Model

**GET** `/v1/models/{model_id}`

Get a specific model.

Use the response to look up information about a specific model or to resolve a model alias to a model ID.
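
As a minimal sketch of alias resolution, the function below requests a model and prints the `id` field of the response. The name `resolve_model_id` is hypothetical, and the sketch assumes `curl` and `jq` are installed. The URL and headers follow the request example on this page.

```bash
# Hypothetical helper: print the model ID that an alias (or ID) resolves to.
# Assumes curl and jq are installed and ANTHROPIC_API_KEY is set.
resolve_model_id() {
  local body
  # --fail makes curl exit non-zero on HTTP status 400 and above.
  body=$(curl --silent --show-error --fail \
    "https://api.anthropic.com/v1/models/$1" \
    -H 'anthropic-version: 2026-10-21' \
    -H "Authorization: Bearer $ANTHROPIC_API_KEY") || return 1
  # -r prints the ID without quotes; -e exits non-zero if there is no ID.
  printf '%s' "$body" | jq -er '.id // empty'
}
```

For example, `resolve_model_id "$MODEL_ID"` prints the resolved ID, which you can log to record exactly which model an alias pointed to.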

## Path parameters

- `model_id: string`

  Model identifier or alias.

## Headers

- `"anthropic-version": optional string`

  The version of the Claude API you want to use.

  Read more about [versioning and our version history](https://platform.claude.com/docs/en/api/versioning?sdk=http).

- `"anthropic-beta": optional array of AnthropicBeta`

  Optional header that specifies one or more beta versions to use.

  - `string`

  - `"computer-use-2024-10-22"`

  - `"computer-use-2025-01-24"`

  - `"output-128k-2025-02-19"`

  - `"mcp-client-2025-04-04"`

  - `"mcp-client-2025-11-20"`

  - `"dev-full-thinking-2025-05-14"`

  - `"interleaved-thinking-2025-05-14"`

  - `"code-execution-2025-05-22"`

  - `"context-1m-2025-08-07"`

  - `"context-management-2025-06-27"`

  - `"model-context-window-exceeded-2025-08-26"`

  - `"fast-mode-2026-02-01"`

  - `"output-300k-2026-03-24"`

  - `"user-profiles-2026-03-24"`

  - `"user-profiles-2026-08-18"`

  - `"user-profiles-2026-09-04"`

  - `"advisor-tool-2026-03-01"`

  - `"managed-agents-2026-04-01"`

  - `"dreaming-2026-04-21"`

  - `"thinking-token-count-2026-05-13"`

  - `"server-side-fallback-2026-06-01"`

  - `"server-side-fallback-2026-07-01"`

  - `"fallback-credit-2026-06-01"`

  - `"fallback-credit-2026-07-01"`

  - `"agent-memory-2026-07-22"`

  - `"mid-conversation-tool-changes-2026-07-01"`

  - `"compact-2026-01-12"`

  - `"computer-use-2025-11-24"`

  - `"mcp-tunnels-2026-06-22"`

  - `"structured-outputs-2025-11-13"`

  - `"task-budgets-2026-03-13"`

  - `"thinking-display-updates-2026-08-18"`

  - `"mid-conversation-output-config-2026-07-01"`

  - `"thinking-binding-controls-2026-08-01"`

  - `"mid-conversation-system-clear-at-2026-08-21"`

  - `"compact-2026-09-04"`

  - `"inline-tools-2026-09-15"`

  - `"mcp-client-2026-09-15"`

  - `"ce-plugins-2026-09-01"`

  - `"spend-limit-reads-2026-09-26"`

  - `"telemetry-destinations-2026-08-11"`

  - `"webhooks-2026-10-07"`

  - `"admin-user-sign-out-2026-10-08"`

  - `"message-threads-2026-08-12"`

  - `"analytics-usage-cost-2026-08-24"`

  - `"experimental-claude-tag-2026-10-21"`

  - `"admin-ip-allowlist-2026-10-22"`

  - `"ce-claude-code-managed-settings-2026-10-06"`

  - `"ce-connectors-2026-09-16"`

  - `"ce-project-tags-2026-10-09"`

  - `"efs-2026-10-01"`

  - `"google-managed-data-controls-2026-09-01"`

  - `"mcp-client-2026-11-21"`

  - `"platform-efs-attestation-2026-11-05"`

  - `"resumption-2026-10-08"`

  - `"thinking-display-titles-2026-12-01"`

  - `"user-profiles-billing-2026-10-01"`

- `"anthropic-workspace-id": optional string`

  Optional header to select the Workspace for this request. The value is a Workspace ID (for example, `wrkspc_011CZkZaBF1tNoB5wlCeusgy`).

  Only needed for credentials that can act on more than one Workspace. A credential that belongs to a specific Workspace may omit it; if sent, it must match that Workspace.
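
The sketch below shows one way to send the two optional headers only when you have values for them. The names `get_model`, `BETAS`, and `WORKSPACE_ID` are hypothetical, and the sketch assumes that multiple beta values are joined with commas in a single `anthropic-beta` header.

```bash
# Hypothetical helper: fetch a model, adding optional headers only when set.
# BETAS and WORKSPACE_ID are hypothetical variable names.
# Assumption: BETAS holds one or more beta values joined with commas.
get_model() {
  # ${VAR:+...} expands to the -H option and its value only if VAR is non-empty.
  curl --silent --show-error "https://api.anthropic.com/v1/models/$1" \
    -H 'anthropic-version: 2026-10-21' \
    -H "Authorization: Bearer $ANTHROPIC_API_KEY" \
    ${BETAS:+-H "anthropic-beta: $BETAS"} \
    ${WORKSPACE_ID:+-H "anthropic-workspace-id: $WORKSPACE_ID"}
}
```

Leaving `WORKSPACE_ID` unset suits a credential that belongs to a specific Workspace, since omitting the header avoids sending a value that does not match.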

## Returns

- `BetaModelInfo object`

  - `type: "model"`

    Object type.

    For Models, this is always `"model"`.

    default: model

  - `id: string`

    Unique model identifier.

  - `allowed_fallback_models: array of string or null`

    Model IDs this model accepts as `fallbacks[i].model` on the Messages API. An empty list means the `fallbacks` parameter is not supported for this model as primary.

  - `capabilities: BetaModelCapabilities or null`

    Object mapping capability names to their support details. Keys are always present for all known capabilities.

    - `async_tools: BetaCapabilitySupport`

      Whether the model accepts async tools: the `wait_20261101` tool, a `tool_result` whose `status` is `running`, and later results for the same tool call. When `supported` is false, a request that uses any of them gets a 400 from this model.

      - `supported: boolean`

        Whether this capability is supported by the model.

    - `batch: BetaCapabilitySupport`

      Whether the model supports the Batch API.

    - `citations: BetaCapabilitySupport`

      Whether the model supports citation generation.

    - `code_execution: BetaCapabilitySupport`

      Whether code that the model runs in the code execution tool can call the request's other tools, as in programmatic tool calling and dynamic filtering for web search and web fetch. Support for the code execution tool itself is in `server_tools.code_execution`.

    - `compaction: BetaCompactionCapability or null`

      Server-side compaction support (the top-level `compaction` parameter) and the accepted `compaction.type` values.

      - `summarize: BetaCapabilitySupport`

        Whether the `summarize` compaction type is supported.

      - `supported: boolean`

        Whether this capability is supported by the model.

    - `context_management: BetaContextManagementCapability`

      Context management support and available strategies.

      - `clear_thinking_20251015: BetaCapabilitySupport or null`

        Whether the `clear_thinking_20251015` strategy is supported.

      - `clear_tool_uses_20250919: BetaCapabilitySupport or null`

        Whether the `clear_tool_uses_20250919` strategy is supported.

      - `compact_20260112: BetaCapabilitySupport or null`

        Whether the `compact_20260112` strategy is supported.

      - `supported: boolean`

        Whether this capability is supported by the model.

    - `effort: BetaEffortCapability`

      Effort (`reasoning_effort`) support and available levels.

      - `high: BetaCapabilitySupport`

        Whether the model supports the `high` effort level.

      - `low: BetaCapabilitySupport`

        Whether the model supports the `low` effort level.

      - `max: BetaCapabilitySupport`

        Whether the model supports the `max` effort level.

      - `medium: BetaCapabilitySupport`

        Whether the model supports the `medium` effort level.

      - `supported: boolean`

        Whether this capability is supported by the model.

      - `xhigh: BetaCapabilitySupport or null`

        Whether the model supports the `xhigh` effort level.

    - `image_input: BetaCapabilitySupport`

      Whether the model accepts image content blocks.

    - `pdf_input: BetaCapabilitySupport`

      Whether the model accepts PDF content blocks.

    - `server_tools: BetaServerToolsCapability`

      Whether this model supports the web search and code execution server tools. `supported` is true when the model supports at least one of the tools. A supported tool can still be rejected for your organization, for example when an admin has turned web search off.

      - `code_execution: BetaCapabilitySupport`

        Whether the model supports the code execution tool: true when the model supports at least one version of the tool, not necessarily every version.

      - `supported: boolean`

        Whether this capability is supported by the model.

      - `web_search: BetaCapabilitySupport`

        Whether the model supports the web search tool: true when the model supports at least one version of the tool, not necessarily every version.

    - `structured_outputs: BetaCapabilitySupport`

      Whether the model supports structured outputs (JSON mode and strict tool schemas).

    - `thinking: BetaThinkingCapability`

      Thinking capability and supported type configurations.

      - `supported: boolean`

        Whether this capability is supported by the model.

      - `types: BetaThinkingTypes`

        Supported thinking type configurations.

        - `adaptive: BetaCapabilitySupport`

          Whether the model accepts thinking with type `adaptive` (the model decides whether and how much to think).

        - `between_tools: BetaCapabilitySupport`

          Whether the model accepts thinking with type `between_tools` (thinking is turned off, and any short progress updates the model writes between tool calls are returned as thinking blocks). False exactly when a request that sends it gets a 400 from this model. A request that sends `between_tools` can still be rejected for another reason, such as an effort level the model does not allow with thinking off.

        - `disabled: BetaCapabilitySupport`

          Whether the model accepts thinking with type `disabled` (thinking is turned off). False exactly when a request that sends it gets a 400 from this model. True on a model that does not support thinking. A request that sends `disabled` can still be rejected for another reason, such as an effort level the model does not allow with thinking off.

        - `enabled: BetaCapabilitySupport`

          Whether the model accepts thinking with type `enabled` (extended thinking with a caller-set `budget_tokens`).

  - `created_at: string`

    RFC 3339 datetime string representing the time at which the model was released. May be set to an epoch value if the release date is unknown.

    format: date-time

  - `deprecated_at: string or null`

    RFC 3339 datetime string representing the time of the model's most recent deprecation. Populated for `deprecated` and `retired` models; `null` while the model is `active`.

    format: date-time

  - `display_name: string`

    A human-readable name for the model.

  - `lifecycle: "active" or "deprecated" or "retired"`

    The model's current lifecycle stage.

    - `active`: The model is available for use, open to new adopters, and not scheduled for retirement.
    - `deprecated`: The model remains callable for organizations with existing access, but is headed for retirement and closed to new adopters.
    - `retired`: The model is no longer available for use; inference requests naming it fail. It remains in the catalogue as the historical record of its retirement.

    default: active

    - `"active"`

    - `"deprecated"`

    - `"retired"`

  - `line: BetaModelLine or null`

    The model line this model belongs to, such as `opus` for both Claude Opus 4.5 and Claude Opus 4.6. More lines may be added. `null` when the model belongs to no line; do not infer a line from the `id`.

    - `"haiku"`

    - `"sonnet"`

    - `"opus"`

    - `"fable"`

    - `"mythos"`

  - `max_input_tokens: number or null`

    Maximum input context window size in tokens for this model.

  - `max_tokens: number or null`

    Maximum value for the `max_tokens` parameter when using this model.

  - `retires_at: string or null`

    RFC 3339 datetime string representing the model's currently scheduled retirement date. The schedule can be revised until retirement occurs; `null` while the model is `active` or while no retirement is scheduled. A past date on a `deprecated` model means retirement is overdue, not that it has occurred: `lifecycle` is the retirement signal.

    format: date-time
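
The interaction between `lifecycle` and `retires_at` can be sketched as follows: check `lifecycle` first, and consult `retires_at` only for `deprecated` models. The name `lifecycle_summary` and its output strings are hypothetical. The sketch assumes `jq` is installed and that `retires_at` is in UTC (`Z` suffix), so timestamps can be compared as strings.

```bash
# Hypothetical helper: read a model object on stdin and print a status line.
# Optional $1 overrides the current time (UTC, YYYY-MM-DDTHH:MM:SS).
# Assumption: retires_at is in UTC, so its first 19 characters sort by time.
lifecycle_summary() {
  local now
  now=${1:-$(date -u +%Y-%m-%dT%H:%M:%S)}
  jq -r --arg now "$now" '
    # lifecycle, not retires_at, signals that retirement has happened.
    if .lifecycle == "retired" then "retired"
    elif .lifecycle == "active" then "active"
    elif .retires_at == null then "deprecated: no retirement scheduled"
    # A past date on a deprecated model means overdue, not retired.
    elif .retires_at[0:19] < $now then "deprecated: retirement overdue"
    else "deprecated: retires at \(.retires_at)"
    end'
}
```

With a response saved to a file such as `model.json` (a hypothetical name), run `lifecycle_summary < model.json`.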

## Errors

Any method can also return the general [HTTP errors](https://platform.claude.com/docs/en/api/errors?sdk=http).

Each code below is the value of `error.details.error_code` in the response body.

- `claude_code_key_creator_not_member` (HTTP status 400)

  The API key belongs to the Claude Code workspace, and the user who created it is no longer a member of the organization or of that workspace.

- `organization_on_hold` (HTTP status 400)

  Anthropic has disabled the organization for trust and safety reasons. An organization disabled for any other reason, such as billing, does not get this code. `appeal_url`, when present, is where the organization can appeal.
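
Both codes share HTTP status 400, so a client needs `error.details.error_code` to tell them apart. The sketch below shows one way to branch on it. The name `explain_error` and its messages are hypothetical, and `jq` is assumed to be installed.

```bash
# Hypothetical helper: read an error response body on stdin and describe it.
explain_error() {
  jq -r '
    # $d is null when the body has no error.details object.
    .error.details as $d
    | if $d.error_code == "claude_code_key_creator_not_member" then
        "key creator is no longer a member"
      elif $d.error_code == "organization_on_hold" then
        "organization on hold"
      else
        "other error"
      end'
}
```

The final branch covers the general HTTP errors and any code the function does not recognize.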

## Example

```bash
# Set MODEL_ID (a model ID or alias) and ANTHROPIC_API_KEY before running.
curl "https://api.anthropic.com/v1/models/$MODEL_ID" \
    -H 'anthropic-version: 2026-10-21' \
    -H "Authorization: Bearer $ANTHROPIC_API_KEY"
```

### Response (200)

```json
{
  "id": "claude-opus-5-5",
  "allowed_fallback_models": [
    "string"
  ],
  "capabilities": {
    "async_tools": {
      "supported": true
    },
    "batch": {
      "supported": true
    },
    "citations": {
      "supported": true
    },
    "code_execution": {
      "supported": true
    },
    "compaction": {
      "summarize": {
        "supported": true
      },
      "supported": true
    },
    "context_management": {
      "clear_thinking_20251015": {
        "supported": true
      },
      "clear_tool_uses_20250919": {
        "supported": true
      },
      "compact_20260112": {
        "supported": true
      },
      "supported": true
    },
    "effort": {
      "high": {
        "supported": true
      },
      "low": {
        "supported": true
      },
      "max": {
        "supported": true
      },
      "medium": {
        "supported": true
      },
      "supported": true,
      "xhigh": {
        "supported": true
      }
    },
    "image_input": {
      "supported": true
    },
    "pdf_input": {
      "supported": true
    },
    "server_tools": {
      "code_execution": {
        "supported": true
      },
      "supported": true,
      "web_search": {
        "supported": true
      }
    },
    "structured_outputs": {
      "supported": true
    },
    "thinking": {
      "supported": true,
      "types": {
        "adaptive": {
          "supported": true
        },
        "between_tools": {
          "supported": true
        },
        "disabled": {
          "supported": true
        },
        "enabled": {
          "supported": true
        }
      }
    }
  },
  "created_at": "2026-09-21T00:00:00Z",
  "deprecated_at": "2019-12-27T18:11:19.117Z",
  "display_name": "Claude Opus 5.5",
  "lifecycle": "active",
  "line": "opus",
  "max_input_tokens": 0,
  "max_tokens": 0,
  "retires_at": "2019-12-27T18:11:19.117Z",
  "type": "model"
}
```
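
A response like this one can drive checks before you send an inference request. The sketch below tests a capability by its dotted path and tests whether a model ID is an allowed fallback. The names `supports` and `accepts_fallback` are hypothetical, `jq` is assumed to be installed, and treating `null` as "not supported" is this sketch's assumption.

```bash
# Hypothetical helper: read a model object on stdin and exit 0 if the
# capability at dotted path $1 (such as effort.xhigh) is supported.
# Assumption: a null or missing capability counts as not supported.
supports() {
  jq -e --arg path "$1" '
    getpath(["capabilities"] + ($path | split(".")) + ["supported"]) == true
  ' >/dev/null
}

# Hypothetical helper: exit 0 if $1 is listed in allowed_fallback_models.
# Assumption: a null list is treated the same as an empty list.
accepts_fallback() {
  jq -e --arg id "$1" '
    any((.allowed_fallback_models // [])[]; . == $id)
  ' >/dev/null
}
```

For example, `supports thinking.types.adaptive < model.json` (with `model.json` as a hypothetical saved response) succeeds only when that thinking type is supported. A passing check does not guarantee acceptance: a supported server tool can still be turned off for your organization.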

## Example (Claude Platform on AWS)

```bash
# Signs the request with AWS SigV4; --aws-sigv4 requires curl 7.75.0 or later.
curl "https://aws-external-anthropic.$AWS_REGION.api.aws/v1/models/$MODEL_ID" \
    -H 'anthropic-version: 2026-10-21' \
    --aws-sigv4 "aws:amz:$AWS_REGION:aws-external-anthropic" \
    --user "$AWS_ACCESS_KEY_ID:$AWS_SECRET_ACCESS_KEY" \
    -H "x-amz-security-token: $AWS_SESSION_TOKEN" \
    -H "anthropic-workspace-id: $ANTHROPIC_AWS_WORKSPACE_ID"
```

## Example (Google Cloud, Anthropic managed)

```bash
# Authenticates with an access token from Application Default Credentials.
curl "https://claude.googleapis.com/v1/projects/$ANTHROPIC_GOOGLE_CLOUD_PROJECT/locations/global/workspaces/$ANTHROPIC_GOOGLE_CLOUD_WORKSPACE_ID/invoke/v1/models/$MODEL_ID" \
    -H 'anthropic-version: 2026-10-21' \
    -H "Authorization: Bearer $(gcloud auth application-default print-access-token)"
```