---
title: Get Activity Summaries
url: https://platform.claude.com/docs/en/api/beta/organization/analytics/summaries/list
---

# Get Activity Summaries

**GET** `/v1/organizations/analytics/summaries`

Get organization-wide activity summaries for a date range.

Returns one entry per day in `data`, from `starting_date` (inclusive) to
`ending_date` (exclusive), using the same `data` / `next_page` envelope as the
other analytics list endpoints. The series is currently returned in full, so
`next_page` is always null.

Data is typically available with a 1-day lag and may be revised by a few
percent over the following days. When `ending_date` is omitted, it defaults to
the day after the most recent available day, so the last entry covers the most
recent available day.

The series can be scoped to an RBAC group
via `filter[]=rbac_group_id:{id}`. Available to organizations on a Claude
Enterprise plan. Requires an API key with the `read:analytics` scope.
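
Because the start is inclusive and the end is exclusive, the day named by `ending_date` gets no entry of its own. A minimal sketch of which days a request should cover, assuming GNU `date` is available; `covered_days` is a hypothetical helper and makes no API call:

```bash
# Hypothetical helper: print each UTC day in [starting_date, ending_date).
# Assumes GNU `date` (for -d parsing).
covered_days() {
  local day end
  day=$(date -u -d "$1" +%s) || return 1   # midnight UTC on starting_date
  end=$(date -u -d "$2" +%s) || return 1   # midnight UTC on ending_date
  while [ "$day" -lt "$end" ]; do          # strict comparison excludes ending_date
    date -u -d "@$day" +%F
    day=$((day + 86400))                   # advance one day of Unix time
  done
}

covered_days 2026-01-15 2026-01-18
# 2026-01-15
# 2026-01-16
# 2026-01-17
```

To include a given day as the last entry, pass the following day as `ending_date`.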

## Query parameters

- `starting_date: string`

  UTC date in YYYY-MM-DD format. Start of the date range (inclusive). Must be no earlier than 2026-01-01. Data is typically available with a 1-day lag and may be revised by a few percent over the following days. The lag varies by query; if the date is too recent, the error names the latest available day.

  format: date

- `ending_date: optional string`

  UTC date in YYYY-MM-DD format. End of the date range (exclusive). Data is typically available with a 1-day lag, so this can be at most today. When omitted, it defaults to the day after the most recent available day (typically today), so the last entry covers the most recent available day. Data may be revised by a few percent over the following days. The range may span at most 366 days.

  format: date

- `"filter[]": optional array of string`

  Filters in the form `dimension:value`, at most 100 entries. Only `rbac_group_id` is supported (e.g. `filter[]=rbac_group_id:{id}`); repeat the parameter to match members of any of several groups (logical OR). A filter scopes the whole day series to members of the matching group(s), re-aggregated from member-level activity. Org-wide seat and invite fields, and the adoption rates derived from them, are null on scoped rows. `rbac_group_id` accepts either the tagged ID (`rbac_group_...`, as emitted in responses and by the spend-limits API) or a bare group UUID, and matches users who belonged to the group at any point during each UTC day (time-of-usage attribution).

  maxItems: 100

- `limit: optional number`

  Number of results per page (1-1000, default 100). The day series (at most 366 entries) is currently returned in full in a single page, so `limit` does not yet shorten it.

  minimum: 1, maximum: 1000

- `page: optional string`

  Opaque cursor from a previous response's `next_page` field. `next_page` is currently always null, so there is never a cursor to send.
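
Since one request spans at most 366 days, a longer history has to be fetched as several date windows. A minimal sketch of that split, assuming GNU `date`; `split_range` is a hypothetical helper that checks only the 2026-01-01 floor and the 366-day cap, and leaves the "too recent" check to the server because availability varies by query:

```bash
# Hypothetical helper: split [start, end) into windows of at most 366 days.
# Prints one "starting_date ending_date" pair per line. Assumes GNU `date`.
split_range() {
  local start end floor next
  local max=$((366 * 86400))               # documented cap, in seconds
  start=$(date -u -d "$1" +%s) || return 1
  end=$(date -u -d "$2" +%s) || return 1
  floor=$(date -u -d 2026-01-01 +%s)       # earliest allowed starting_date
  if [ "$start" -lt "$floor" ]; then
    echo "starting_date must be 2026-01-01 or later" >&2
    return 1
  fi
  while [ "$start" -lt "$end" ]; do
    next=$((start + max))
    if [ "$next" -gt "$end" ]; then next=$end; fi   # clamp the final window
    printf '%s %s\n' "$(date -u -d "@$start" +%F)" "$(date -u -d "@$next" +%F)"
    start=$next
  done
}

split_range 2026-01-01 2027-06-01
# 2026-01-01 2027-01-02
# 2027-01-02 2027-06-01
```

Each window starts on the previous window's `ending_date`. Because that bound is exclusive, no day is skipped or requested twice.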

## Headers

- `"anthropic-version": optional string`

  The version of the Claude API you want to use.

  Read more about [versioning and our version history](https://platform.claude.com/docs/en/api/versioning?sdk=http).

## Returns

- `data: array of BetaAnalyticsSingleDayActivitySummary`

  One entry per day in the requested range, ascending by date.

  - `assigned_seat_count: number or null`

    Number of seats currently assigned to members. Null when the response is scoped to an RBAC group, because seat assignment is org-wide and has no per-group analogue.

  - `cowork_daily_active_user_count: number`

    Number of users with Cowork activity on the requested day.

  - `cowork_monthly_active_user_count: number`

    Number of users with Cowork activity in the 30-day rolling window.

  - `cowork_weekly_active_user_count: number`

    Number of users with Cowork activity in the 7-day rolling window.

  - `daily_active_user_count: number`

    Number of users with token consumption on the requested day.

  - `daily_adoption_rate: number or null`

    Percentage of assigned seats with activity on the requested day (`DAU / assigned_seat_count * 100`). Null when the response is scoped to an RBAC group.

  - `ending_at: string`

    End of the aggregation period (exclusive), UTC midnight in RFC 3339 format (e.g. `2026-01-16T00:00:00Z`).

    format: date-time

  - `monthly_active_user_count: number`

    Number of users with token consumption in the 30-day rolling window.

  - `monthly_adoption_rate: number or null`

    Percentage of assigned seats with activity in the 30-day rolling window (`MAU / assigned_seat_count * 100`). Null when the response is scoped to an RBAC group.

  - `pending_invite_count: number or null`

    Number of pending invitations to join the organization. Null when the response is scoped to an RBAC group.

  - `starting_at: string`

    Start of the aggregation period (inclusive), UTC midnight in RFC 3339 format (e.g. `2026-01-15T00:00:00Z`).

    format: date-time

  - `weekly_active_user_count: number`

    Number of users with token consumption in the 7-day rolling window.

  - `weekly_adoption_rate: number or null`

    Percentage of assigned seats with activity in the 7-day rolling window (`WAU / assigned_seat_count * 100`). Null when the response is scoped to an RBAC group.

  - `chat_cowork_unified_daily_active_user_count: optional number or null`

    Number of users with activity in Chat and Cowork unified on the requested day. Omitted from the response where Chat and Cowork unified is not available.

  - `chat_cowork_unified_monthly_active_user_count: optional number or null`

    Number of users with activity in Chat and Cowork unified in the 28-day rolling window (30 days when the request filters by `rbac_group_id`). Omitted from the response where Chat and Cowork unified is not available.

  - `chat_cowork_unified_weekly_active_user_count: optional number or null`

    Number of users with activity in Chat and Cowork unified in the 7-day rolling window. Omitted from the response where Chat and Cowork unified is not available.

  - `chat_daily_active_user_count: optional number or null`

    Number of users with claude.ai (chat) activity on the requested day. Omitted from the response while the per-product breakdown is not enabled for this organization.

  - `chat_monthly_active_user_count: optional number or null`

    Number of users with claude.ai (chat) activity in the 30-day rolling window. Omitted from the response while the per-product breakdown is not enabled for this organization.

  - `chat_weekly_active_user_count: optional number or null`

    Number of users with claude.ai (chat) activity in the 7-day rolling window. Omitted from the response while the per-product breakdown is not enabled for this organization.

  - `claude_code_daily_active_user_count: optional number or null`

    Number of users with Claude Code activity on the requested day. Omitted from the response while the per-product breakdown is not enabled for this organization.

  - `claude_code_monthly_active_user_count: optional number or null`

    Number of users with Claude Code activity in the 30-day rolling window. Omitted from the response while the per-product breakdown is not enabled for this organization.

  - `claude_code_weekly_active_user_count: optional number or null`

    Number of users with Claude Code activity in the 7-day rolling window. Omitted from the response while the per-product breakdown is not enabled for this organization.

  - `claude_design_daily_active_user_count: optional number or null`

    Number of users with Claude Design activity on the requested day. Omitted from the response while the per-product breakdown is not enabled for this organization.

  - `claude_design_monthly_active_user_count: optional number or null`

    Number of users with Claude Design activity in the 30-day rolling window. Omitted from the response while the per-product breakdown is not enabled for this organization.

  - `claude_design_weekly_active_user_count: optional number or null`

    Number of users with Claude Design activity in the 7-day rolling window. Omitted from the response while the per-product breakdown is not enabled for this organization.

  - `claude_tag_daily_active_user_count: optional number or null`

    Number of Slack users active in Claude Tag on the requested day. Counts distinct Slack users, including users who have not linked a Claude account, so it can exceed `daily_active_user_count` and `assigned_seat_count`. Null when the day has no measured value, when Claude Tag data cannot be read for the request, or when the response is scoped to an RBAC group (an unlinked user belongs to no group). Omitted from the response on deployments that do not offer Claude Tag reporting.

  - `claude_tag_monthly_active_user_count: optional number or null`

    Number of Slack users active in Claude Tag in the 28-day rolling window. Counts distinct Slack users, including users who have not linked a Claude account, so it can exceed `daily_active_user_count` and `assigned_seat_count`. Null on a day with no measured value, when Claude Tag data cannot be read for the request, and when the response is scoped to an RBAC group, because an unlinked user belongs to no group. Omitted from the response on deployments that do not offer Claude Tag reporting.

  - `claude_tag_weekly_active_user_count: optional number or null`

    Number of Slack users active in Claude Tag in the 7-day rolling window. Counts distinct Slack users, including users who have not linked a Claude account, so it can exceed `daily_active_user_count` and `assigned_seat_count`. Null on a day with no measured value, when Claude Tag data cannot be read for the request, and when the response is scoped to an RBAC group, because an unlinked user belongs to no group. Omitted from the response on deployments that do not offer Claude Tag reporting.

  - `office_agent_daily_active_user_count: optional number or null`

    Number of users with Claude in Office activity on the requested day. Omitted from the response while the per-product breakdown is not enabled for this organization.

  - `office_agent_monthly_active_user_count: optional number or null`

    Number of users with Claude in Office activity in the 30-day rolling window. Omitted from the response while the per-product breakdown is not enabled for this organization.

  - `office_agent_weekly_active_user_count: optional number or null`

    Number of users with Claude in Office activity in the 7-day rolling window. Omitted from the response while the per-product breakdown is not enabled for this organization.

  - `science_daily_active_user_count: optional number or null`

    Number of users with Claude Science activity on the requested day. Omitted from the response while the per-product breakdown is not enabled for this organization.

  - `science_entitled_user_count: optional number or null`

    Number of users with a Claude Science seat entitlement (per-seat RBAC) at the time of the daily snapshot. This is the top of the Claude Science funnel and is independent of the org-level Claude Science toggle. Null when the response is scoped to an RBAC group, because entitlement is org-wide and has no per-group analogue. Omitted from the response while the per-product breakdown is not enabled for this organization.

  - `science_monthly_active_user_count: optional number or null`

    Number of users with Claude Science activity in the 30-day rolling window. Omitted from the response while the per-product breakdown is not enabled for this organization.

  - `science_weekly_active_user_count: optional number or null`

    Number of users with Claude Science activity in the 7-day rolling window. Omitted from the response while the per-product breakdown is not enabled for this organization.

- `next_page: string or null`

  Opaque cursor for the next page, or null if there are no more results. Currently always null, because the day series is returned in full.
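
The daily, weekly, and monthly adoption rates share one formula: active users divided by `assigned_seat_count`, times 100. A minimal sketch of that arithmetic follows. `adoption_rate` and its sample inputs are hypothetical, and both the two-decimal rounding and the handling of zero seats are assumptions rather than documented server behavior:

```bash
# Hypothetical helper: adoption_rate ACTIVE_USERS ASSIGNED_SEATS
# Pass the literal string "null" as the seat count for group-scoped rows.
adoption_rate() {
  # Scoped rows have no seat count, so there is no rate to compute.
  # Assumption: zero seats also yields null instead of dividing by zero.
  if [ "$2" = "null" ] || [ "$2" -eq 0 ]; then
    echo null
    return 0
  fi
  # Assumption: round to two decimals for display.
  awk -v active="$1" -v seats="$2" 'BEGIN { printf "%.2f\n", active / seats * 100 }'
}

adoption_rate 42 120    # 35.00 (made-up DAU and seat count)
adoption_rate 42 null   # null  (row scoped to an RBAC group)
```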

## Example

```bash
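# -G sends the -d data as a query string; ending_date is omitted, so the series
# runs through the most recent available day.
curl -G https://api.anthropic.com/v1/organizations/analytics/summaries \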
    -H 'anthropic-version: 2026-10-21' \
    -H "Authorization: Bearer $ANTHROPIC_API_KEY" \
    -d 'starting_date=2026-09-01'
```
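
The same request can be bounded with `ending_date` and scoped to one or more RBAC groups by repeating `filter[]`. A minimal sketch that reuses the URL and headers of the basic call; `fetch_group_summaries` is a hypothetical wrapper, and any group IDs you pass must come from your own organization:

```bash
# Hypothetical wrapper: fetch_group_summaries START END GROUP_ID...
fetch_group_summaries() {
  local start="$1" end="$2" count group
  shift 2
  count=$#
  if [ "$count" -gt 100 ]; then
    echo "at most 100 filter[] entries are allowed" >&2
    return 1
  fi
  # Append one filter[] option per group, then drop the raw group IDs.
  # --data-urlencode encodes only the value, so the name is pre-encoded.
  for group in "$@"; do
    set -- "$@" --data-urlencode "filter%5B%5D=rbac_group_id:$group"
  done
  shift "$count"
  curl -G https://api.anthropic.com/v1/organizations/analytics/summaries \
      -H 'anthropic-version: 2026-10-21' \
      -H "Authorization: Bearer $ANTHROPIC_API_KEY" \
      -d "starting_date=$start" \
      -d "ending_date=$end" \
      "$@"
}
```

For example, `fetch_group_summaries 2026-09-01 2026-09-08 "$GROUP_A" "$GROUP_B"` (with two hypothetical variables holding group IDs) requests seven days of activity for members of either group.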

### Response (200)

```json
{
  "data": [
    {
      "assigned_seat_count": 0,
      "cowork_daily_active_user_count": 0,
      "cowork_monthly_active_user_count": 0,
      "cowork_weekly_active_user_count": 0,
      "daily_active_user_count": 0,
      "daily_adoption_rate": 0,
      "ending_at": "2019-12-27T18:11:19.117Z",
      "monthly_active_user_count": 0,
      "monthly_adoption_rate": 0,
      "pending_invite_count": 0,
      "starting_at": "2019-12-27T18:11:19.117Z",
      "weekly_active_user_count": 0,
      "weekly_adoption_rate": 0,
      "chat_cowork_unified_daily_active_user_count": 0,
      "chat_cowork_unified_monthly_active_user_count": 0,
      "chat_cowork_unified_weekly_active_user_count": 0,
      "chat_daily_active_user_count": 0,
      "chat_monthly_active_user_count": 0,
      "chat_weekly_active_user_count": 0,
      "claude_code_daily_active_user_count": 0,
      "claude_code_monthly_active_user_count": 0,
      "claude_code_weekly_active_user_count": 0,
      "claude_design_daily_active_user_count": 0,
      "claude_design_monthly_active_user_count": 0,
      "claude_design_weekly_active_user_count": 0,
      "claude_tag_daily_active_user_count": 0,
      "claude_tag_monthly_active_user_count": 0,
      "claude_tag_weekly_active_user_count": 0,
      "office_agent_daily_active_user_count": 0,
      "office_agent_monthly_active_user_count": 0,
      "office_agent_weekly_active_user_count": 0,
      "science_daily_active_user_count": 0,
      "science_entitled_user_count": 0,
      "science_monthly_active_user_count": 0,
      "science_weekly_active_user_count": 0
    }
  ],
  "next_page": "next_page"
}
```
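
Optional fields can be present with a number, present as null, or omitted entirely, and the last two cases have different documented causes. A minimal sketch that keeps them apart, assuming `jq` is installed; `field_state` is a hypothetical helper that reads a response body on standard input:

```bash
# Hypothetical helper: field_state FIELD_NAME < response body
# Prints one tab-separated "date state" line per entry in data. Assumes `jq`.
field_state() {
  jq -r --arg key "$1" '
    .data[]
    | [ .starting_at[0:10],                          # YYYY-MM-DD part of the timestamp
        (if (has($key) | not) then "omitted"         # key absent from the entry
         elif .[$key] == null then "null"            # key present, no value
         else (.[$key] | tostring) end) ]
    | @tsv'
}
```

For example, `field_state claude_tag_daily_active_user_count < response.json` (a hypothetical saved response). The explicit `has` check matters because `jq` returns `null` for a missing key as well.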