---
title: Get Agent (Amazon Bedrock)
url: https://platform.claude.com/docs/en/api/beta/bedrock/agents/retrieve
---

# Get Agent (Amazon Bedrock)

**GET** `/anthropic/v1/agents/{agent_id}`

Retrieves an agent by ID, either at its most recent version or at a specific version.

## Path parameters

- `agent_id: string`

  Unique identifier of the agent to retrieve.
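
A malformed ID can be caught before a request is sent. This minimal sketch assumes that `agent_id` follows the same pattern as the `id` field in the response; `is_agent_id` is a hypothetical helper name.

```bash
# Hypothetical helper: succeeds when the argument matches the response `id` pattern.
# Assumption: the path parameter uses the same format as the returned `id`.
is_agent_id() {
  # LC_ALL=C keeps the character ranges ASCII-only regardless of locale.
  printf '%s\n' "$1" | LC_ALL=C grep -Eq '^agent_(local_)?01[1-9A-HJ-NP-Za-km-z]{22}$'
}

if is_agent_id "agent_011CZkYpogX7uDKUyvBTophP"; then
  echo "well-formed agent ID"
fi
```

A match confirms only the format, not that the agent exists.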

## Query parameters

- `version: optional number`

  Agent version. Omit for the most recent version. Must be at least 1 if specified.

  format: int32
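
The following sketch shows one way to build the request URL with and without `version`, rejecting values below 1 or above the int32 maximum. The host comes from this page's curl example; `agent_url` is a hypothetical helper name.

```bash
# Hypothetical helper: agent_url REGION AGENT_ID [VERSION]
agent_url() {
  local region="$1" agent_id="$2" version="${3:-}"
  local url="https://bedrock.${region}.amazonaws.com/anthropic/v1/agents/${agent_id}"

  # No version given: omit the parameter to get the most recent version.
  if [ -z "$version" ]; then
    printf '%s\n' "$url"
    return 0
  fi

  # Reject non-digits, zero, and leading zeros.
  case "$version" in
    *[!0-9]* | 0*)
      echo "version must be an integer of at least 1" >&2
      return 1
      ;;
  esac

  # Reject values above the int32 maximum (the length check avoids overflow).
  if [ "${#version}" -gt 10 ] || [ "$version" -gt 2147483647 ]; then
    echo "version must fit in an int32" >&2
    return 1
  fi

  printf '%s?version=%s\n' "$url" "$version"
}

agent_url us-east-1 agent_011CZkYpogX7uDKUyvBTophP 1
```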

## Headers

- `"anthropic-version": optional string`

  The version of the Claude API you want to use.

  Read more about [versioning and our version history](https://platform.claude.com/docs/en/api/versioning?sdk=http).

- `"anthropic-beta": optional array of AnthropicBeta`

  This endpoint is in beta: requests must send `managed-agents-2026-04-01` in this header.

  - `string`

  - `"computer-use-2024-10-22"`

  - `"computer-use-2025-01-24"`

  - `"output-128k-2025-02-19"`

  - `"mcp-client-2025-04-04"`

  - `"mcp-client-2025-11-20"`

  - `"dev-full-thinking-2025-05-14"`

  - `"interleaved-thinking-2025-05-14"`

  - `"code-execution-2025-05-22"`

  - `"context-1m-2025-08-07"`

  - `"context-management-2025-06-27"`

  - `"model-context-window-exceeded-2025-08-26"`

  - `"fast-mode-2026-02-01"`

  - `"output-300k-2026-03-24"`

  - `"user-profiles-2026-03-24"`

  - `"user-profiles-2026-08-18"`

  - `"user-profiles-2026-09-04"`

  - `"advisor-tool-2026-03-01"`

  - `"managed-agents-2026-04-01"`

  - `"dreaming-2026-04-21"`

  - `"thinking-token-count-2026-05-13"`

  - `"server-side-fallback-2026-06-01"`

  - `"server-side-fallback-2026-07-01"`

  - `"fallback-credit-2026-06-01"`

  - `"fallback-credit-2026-07-01"`

  - `"agent-memory-2026-07-22"`

  - `"mid-conversation-tool-changes-2026-07-01"`

  - `"compact-2026-01-12"`

  - `"computer-use-2025-11-24"`

  - `"mcp-tunnels-2026-06-22"`

  - `"structured-outputs-2025-11-13"`

  - `"task-budgets-2026-03-13"`

  - `"thinking-display-updates-2026-08-18"`

  - `"mid-conversation-output-config-2026-07-01"`

  - `"thinking-binding-controls-2026-08-01"`

  - `"mid-conversation-system-clear-at-2026-08-21"`

  - `"compact-2026-09-04"`

  - `"inline-tools-2026-09-15"`

  - `"mcp-client-2026-09-15"`

  - `"ce-plugins-2026-09-01"`

  - `"spend-limit-reads-2026-09-26"`

  - `"telemetry-destinations-2026-08-11"`

  - `"webhooks-2026-10-07"`

  - `"admin-user-sign-out-2026-10-08"`

  - `"message-threads-2026-08-12"`

  - `"analytics-usage-cost-2026-08-24"`

  - `"experimental-claude-tag-2026-10-21"`

  - `"admin-ip-allowlist-2026-10-22"`

  - `"ce-claude-code-managed-settings-2026-10-06"`

  - `"ce-connectors-2026-09-16"`

  - `"ce-project-tags-2026-10-09"`

  - `"efs-2026-10-01"`

  - `"google-managed-data-controls-2026-09-01"`

  - `"mcp-client-2026-11-21"`

  - `"platform-efs-attestation-2026-11-05"`

  - `"resumption-2026-10-08"`

  - `"thinking-display-titles-2026-12-01"`

  - `"user-profiles-billing-2026-10-01"`
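
Because `managed-agents-2026-04-01` is required, it helps to build the header so that this value is always present. This minimal sketch assumes that multiple betas are sent as one comma-separated header value; `beta_header` is a hypothetical helper name.

```bash
# Hypothetical helper: beta_header [EXTRA_BETA...]
# Assumption: multiple betas are joined with commas in a single header.
beta_header() {
  local value='managed-agents-2026-04-01' beta
  for beta in "$@"; do
    case ",$value," in
      *",$beta,"*) ;;                # already present, skip the duplicate
      *) value="$value,$beta" ;;     # append the new beta
    esac
  done
  printf 'anthropic-beta: %s\n' "$value"
}

beta_header
```

The output can be passed to curl as `-H "$(beta_header)"`.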

## Returns

- `BetaManagedAgentsBedrockAgent object`

  A Managed Agents `agent` on Amazon Bedrock.

  - `type: "agent"`

  - `id: string`

    Unique identifier of the agent.

    pattern: `^agent_(local_)?01[1-9A-HJ-NP-Za-km-z]{22}$`

  - `archived_at: string or null`

    When the agent was archived. Null if not archived.

    format: date-time

  - `created_at: string`

    When version 1 was created. The same on every version.

    format: date-time

  - `created_by: BetaManagedAgentsCallerIdentity or null`

    The caller that created the agent. The same on every version. Null when no creator was recorded.

    - `BetaManagedAgentsPersonActor object`

      A person who signed in through an identity provider.

      - `type: "person_actor"`

      - `issuer: string`

        The person's identity provider.

        maxLength: 512

      - `subject: string`

        The person's subject at that identity provider.

        maxLength: 1024

    - `BetaManagedAgentsRoleActor object`

      An IAM role.

      - `type: "role_actor"`

      - `arn: string`

        The IAM role's ARN.

        maxLength: 768

      - `role_id: string`

        The IAM role's unique ID.

        maxLength: 128

    - `BetaManagedAgentsIAMUserActor object`

      An IAM user.

      - `type: "iam_user_actor"`

      - `arn: string`

        The IAM user's ARN at the time of the request. Renaming the user changes its ARN but not its ID.

        maxLength: 768

      - `iam_user_id: string`

        The IAM user's unique ID.

        maxLength: 128

    - `BetaManagedAgentsRootUserActor object`

      The root user of an AWS account.

      - `type: "root_user_actor"`

      - `arn: string`

        The root user's ARN.

        maxLength: 768

  - `description: string or null`

    Description of what the agent does. Null until set.

  - `mcp_servers: array of BetaManagedAgentsGatewayMCPServer`

    MCP servers the agent connects to.

    - `BetaManagedAgentsAWSAgentCoreGatewayMCPServer object`

      An MCP server connection through an Amazon Bedrock AgentCore gateway, as returned in API responses.

      - `type: "aws_agentcore_gateway"`

      - `gateway_arn: string`

        ARN of the gateway.

      - `name: string`

        Unique name of this server, referenced by `mcp_toolset` configurations.

  - `metadata: map[string]`

    Arbitrary key-value metadata.

  - `model: BetaManagedAgentsModelConfig`

    Model the agent uses.

    - `id: BetaManagedAgentsModel`

      The model that powers the agent.

      See [models](https://docs.anthropic.com/en/docs/models-overview) for additional details and options.

      - `"claude-opus-5-6"`

        Powerful intelligence for coding, knowledge work, and long-running agents

      - `"claude-sonnet-5-6"`

        Efficient model for coding and agents

      - `"claude-fable-5-2"`

        Built for the most ambitious work in coding, enterprise workflows, and the sciences

      - `"claude-haiku-5-5"`

        Fastest model for high-volume, real-time tasks

      - `"claude-sonnet-5-5"`

        Efficient model for coding and agents

      - `"claude-opus-5-5"`

        Powerful intelligence for coding, knowledge work, and long-running agents

      - `"claude-fable-5-1"`

        Frontier intelligence for ambitious tasks across coding, scientific discovery, and enterprise workflows

      - `"claude-sonnet-5"`

        Efficient model for coding and agents

      - `"claude-fable-5"`

        Next generation of intelligence for the hardest knowledge work and coding problems

      - `"claude-opus-5"`

        Powerful intelligence for long-running agents and coding

      - `"claude-opus-4-8"`

        Powerful intelligence for long-running agents and coding

      - `"claude-opus-4-7"`

        Powerful intelligence for long-running agents and coding

      - `"claude-opus-4-6"`

        Powerful intelligence for long-running agents and coding

      - `"claude-sonnet-4-6"`

        Best combination of speed and intelligence

      - `"claude-haiku-4-5"`

      - `"claude-haiku-4-5-20251001"`

      - `"claude-opus-4-5"`

        **Deprecated**: Reaches end of life on January 22, 2027. Migrate to `claude-opus-5-5`. See https://docs.anthropic.com/en/docs/resources/model-deprecations for more information.

        Powerful intelligence for long-running agents and coding

      - `"claude-opus-4-5-20251101"`

        **Deprecated**: Reaches end of life on January 22, 2027. Migrate to `claude-opus-5-5`. See https://docs.anthropic.com/en/docs/resources/model-deprecations for more information.

        Powerful intelligence for long-running agents and coding

      - `string`

    - `effort: optional BetaManagedAgentsEffortLow or BetaManagedAgentsEffortMedium or BetaManagedAgentsEffortHigh or 2 more`

      How hard Claude works on each inference call. One of `low`, `medium`, `high`, `xhigh`, or `max`. Always present: when no value is supplied, it resolves to the per-model default at save time.

      - `BetaManagedAgentsEffortLow object`

        Low effort. Favors latency over reasoning depth.

        - `type: "low"`

      - `BetaManagedAgentsEffortMedium object`

        Medium effort. Balances latency and reasoning depth.

        - `type: "medium"`

      - `BetaManagedAgentsEffortHigh object`

        High effort. Favors reasoning depth.

        - `type: "high"`

      - `BetaManagedAgentsEffortXHigh object`

        Extra-high effort. Not all models accept this level.

        - `type: "xhigh"`

      - `BetaManagedAgentsEffortMax object`

        Maximum effort. Favors reasoning depth over latency.

        - `type: "max"`

    - `inference_geo: optional string`

      Geographic region for model inference. When unset, requests fall back to the workspace's `default_inference_geo`.

    - `speed: optional "standard" or "fast"`

      Inference speed mode. `fast` provides significantly faster output token generation at premium pricing. Defaults to `standard`. Not all models support `fast`; invalid combinations are rejected at create time.

      - `"standard"`

      - `"fast"`

  - `multiagent: BetaManagedAgentsBedrockMultiagent or null`

    Multiagent orchestration configuration. Null when the agent is single-threaded.

    - `BetaManagedAgentsBedrockMultiagentCoordinator object`

      Resolved coordinator topology with a concrete agent roster.

      - `type: "coordinator"`

      - `agents: array of BetaManagedAgentsBedrockMultiagentRosterEntry`

        Agents the coordinator may spawn as session threads, each resolved to a specific version.

        - `BetaManagedAgentsAgentReference object`

          A resolved agent reference with a concrete version.

          - `type: "agent"`

          - `id: string`

          - `version: number`

            format: int32

  - `name: string`

    Human-readable name of the agent.

  - `resource_arn: string or null`

    ARN of the agent itself, not of an IAM role. It never changes. Null for an agent that was created without one.

    maxLength: 512

  - `skills: array of BetaManagedAgentsSandboxSkill`

    Folders of skills available to the agent.

    - `BetaManagedAgentsSandboxPathSkill object`

      A folder in the session's sandbox that contains skills, as returned in API responses.

      - `type: "sandbox_path"`

      - `path: string`

        Absolute path of the folder.

    - `BetaManagedAgentsS3MountSkill object`

      An S3 folder that contains skills, as returned in API responses.

      - `type: "s3_mount"`

      - `mount_path: string`

        Where the folder is mounted in the sandbox.

      - `region: string`

        AWS Region of the bucket.

      - `s3_uri: string`

        The S3 folder, with exactly one trailing `/`. `{session_id}` is returned as written.

  - `system: string or null`

    System prompt. Null until set.

  - `tools: array of BetaManagedAgentsBedrockAgentTool`

    Tool configurations available to the agent, with every default filled in.

    - `BetaManagedAgentsAgentToolset20260401 object`

      - `type: "agent_toolset_20260401"`

      - `configs: array of BetaManagedAgentsAgentToolConfig`

        - `BetaManagedAgentsBashToolConfig object`

          Configuration for the bash tool.

          - `type: "bash"`

          - `enabled: boolean`

          - `name: "bash"`

          - `permission_policy: BetaManagedAgentsAlwaysAllowPolicy or BetaManagedAgentsAlwaysAskPolicy or BetaManagedAgentsAutoPolicy`

            Permission policy for tool execution.

            - `BetaManagedAgentsAlwaysAllowPolicy object`

              Tool calls are automatically approved without user confirmation.

              - `type: "always_allow"`

            - `BetaManagedAgentsAlwaysAskPolicy object`

              Tool calls require user confirmation before execution.

              - `type: "always_ask"`

            - `BetaManagedAgentsAutoPolicy object`

              The server decides each tool call individually, based on the tool, its input, and the session content so far. A call judged safe evaluates to allow, and a call judged high-risk evaluates to deny. A call the server cannot judge evaluates to ask, or in some cases to deny, for example when the organization is out of credits or has reached a spend limit.

              - `type: "auto"`

        - `BetaManagedAgentsEditToolConfig object`

          Configuration for the edit tool.

          - `type: "edit"`

          - `enabled: boolean`

          - `name: "edit"`

          - `permission_policy: BetaManagedAgentsAlwaysAllowPolicy or BetaManagedAgentsAlwaysAskPolicy or BetaManagedAgentsAutoPolicy`

            Permission policy for tool execution.

            - `BetaManagedAgentsAlwaysAllowPolicy object`

              Tool calls are automatically approved without user confirmation.

            - `BetaManagedAgentsAlwaysAskPolicy object`

              Tool calls require user confirmation before execution.

            - `BetaManagedAgentsAutoPolicy object`

              The server decides each tool call individually, based on the tool, its input, and the session content so far. A call judged safe evaluates to allow, and a call judged high-risk evaluates to deny. A call the server cannot judge evaluates to ask, or in some cases to deny, for example when the organization is out of credits or has reached a spend limit.

        - `BetaManagedAgentsReadToolConfig object`

          Configuration for the read tool.

          - `type: "read"`

          - `enabled: boolean`

          - `name: "read"`

          - `permission_policy: BetaManagedAgentsAlwaysAllowPolicy or BetaManagedAgentsAlwaysAskPolicy or BetaManagedAgentsAutoPolicy`

            Permission policy for tool execution.

            - `BetaManagedAgentsAlwaysAllowPolicy object`

              Tool calls are automatically approved without user confirmation.

            - `BetaManagedAgentsAlwaysAskPolicy object`

              Tool calls require user confirmation before execution.

            - `BetaManagedAgentsAutoPolicy object`

              The server decides each tool call individually, based on the tool, its input, and the session content so far. A call judged safe evaluates to allow, and a call judged high-risk evaluates to deny. A call the server cannot judge evaluates to ask, or in some cases to deny, for example when the organization is out of credits or has reached a spend limit.

        - `BetaManagedAgentsWriteToolConfig object`

          Configuration for the write tool.

          - `type: "write"`

          - `enabled: boolean`

          - `name: "write"`

          - `permission_policy: BetaManagedAgentsAlwaysAllowPolicy or BetaManagedAgentsAlwaysAskPolicy or BetaManagedAgentsAutoPolicy`

            Permission policy for tool execution.

            - `BetaManagedAgentsAlwaysAllowPolicy object`

              Tool calls are automatically approved without user confirmation.

            - `BetaManagedAgentsAlwaysAskPolicy object`

              Tool calls require user confirmation before execution.

            - `BetaManagedAgentsAutoPolicy object`

              The server decides each tool call individually, based on the tool, its input, and the session content so far. A call judged safe evaluates to allow, and a call judged high-risk evaluates to deny. A call the server cannot judge evaluates to ask, or in some cases to deny, for example when the organization is out of credits or has reached a spend limit.

        - `BetaManagedAgentsGlobToolConfig object`

          Configuration for the glob tool.

          - `type: "glob"`

          - `enabled: boolean`

          - `name: "glob"`

          - `permission_policy: BetaManagedAgentsAlwaysAllowPolicy or BetaManagedAgentsAlwaysAskPolicy or BetaManagedAgentsAutoPolicy`

            Permission policy for tool execution.

            - `BetaManagedAgentsAlwaysAllowPolicy object`

              Tool calls are automatically approved without user confirmation.

            - `BetaManagedAgentsAlwaysAskPolicy object`

              Tool calls require user confirmation before execution.

            - `BetaManagedAgentsAutoPolicy object`

              The server decides each tool call individually, based on the tool, its input, and the session content so far. A call judged safe evaluates to allow, and a call judged high-risk evaluates to deny. A call the server cannot judge evaluates to ask, or in some cases to deny, for example when the organization is out of credits or has reached a spend limit.

        - `BetaManagedAgentsGrepToolConfig object`

          Configuration for the grep tool.

          - `type: "grep"`

          - `enabled: boolean`

          - `name: "grep"`

          - `permission_policy: BetaManagedAgentsAlwaysAllowPolicy or BetaManagedAgentsAlwaysAskPolicy or BetaManagedAgentsAutoPolicy`

            Permission policy for tool execution.

            - `BetaManagedAgentsAlwaysAllowPolicy object`

              Tool calls are automatically approved without user confirmation.

            - `BetaManagedAgentsAlwaysAskPolicy object`

              Tool calls require user confirmation before execution.

            - `BetaManagedAgentsAutoPolicy object`

              The server decides each tool call individually, based on the tool, its input, and the session content so far. A call judged safe evaluates to allow, and a call judged high-risk evaluates to deny. A call the server cannot judge evaluates to ask, or in some cases to deny, for example when the organization is out of credits or has reached a spend limit.

        - `BetaManagedAgentsWebFetchToolConfig object`

          Configuration for the `web_fetch` tool.

          - `type: "web_fetch"`

          - `enabled: boolean`

          - `name: "web_fetch"`

          - `permission_policy: BetaManagedAgentsAlwaysAllowPolicy or BetaManagedAgentsAlwaysAskPolicy or BetaManagedAgentsAutoPolicy`

            Permission policy for tool execution.

            - `BetaManagedAgentsAlwaysAllowPolicy object`

              Tool calls are automatically approved without user confirmation.

            - `BetaManagedAgentsAlwaysAskPolicy object`

              Tool calls require user confirmation before execution.

            - `BetaManagedAgentsAutoPolicy object`

              The server decides each tool call individually, based on the tool, its input, and the session content so far. A call judged safe evaluates to allow, and a call judged high-risk evaluates to deny. A call the server cannot judge evaluates to ask, or in some cases to deny, for example when the organization is out of credits or has reached a spend limit.

          - `url_sources: BetaManagedAgentsWebFetchURLSources or null`

            Which sources contribute URLs the tool may fetch, always in the object form. Null when not set, which allows every source.

            - `client_tool_results: BetaManagedAgentsWebFetchURLSourceToolFilter or null`

              Which custom tools' results contribute URLs that may be fetched. Null when not set, which allows every custom tool's results.

              - `BetaManagedAgentsWebFetchURLSourceAll object`

                Every URL from this source may be fetched. This is the default.

                - `type: "all"`

              - `BetaManagedAgentsWebFetchURLSourceNone object`

                This source contributes no URLs that may be fetched.

                - `type: "none"`

              - `BetaManagedAgentsWebFetchURLSourceOnly object`

                Only the named tools' results contribute URLs that may be fetched.

                - `type: "only"`

                - `tools: array of BetaManagedAgentsWebFetchURLSourceToolReference`

                  The tools whose results contribute. Between 1 and 128 entries, each with a unique name. An empty list is rejected; use `"none"` to exclude every tool's results.

                  - `type: "tool_reference"`

                    Must be `"tool_reference"`.

                  - `name: string`

                    Name of the tool. Matched exactly, so the comparison is case-sensitive.

                    minLength: 1, maxLength: 128

              - `BetaManagedAgentsWebFetchURLSourceExcept object`

                Every tool's results contribute URLs that may be fetched, except the named tools' results.

                - `type: "except"`

                - `tools: array of BetaManagedAgentsWebFetchURLSourceToolReference`

                  The tools whose results do not contribute. Between 1 and 128 entries, each with a unique name. An empty list is rejected; use `"all"` to include every tool's results.

                  - `type: "tool_reference"`

                    Must be `"tool_reference"`.

                  - `name: string`

                    Name of the tool. Matched exactly, so the comparison is case-sensitive.

                    minLength: 1, maxLength: 128

            - `server_tool_results: BetaManagedAgentsWebFetchURLSourceToolFilter or null`

              Which of the `web_search` and `web_fetch` tools' results contribute URLs that may be fetched. Null when not set, which allows both.

            - `user_input: BetaManagedAgentsWebFetchURLSourceUserInput or null`

              Whether URLs in the text of user messages may be fetched. Null when not set, which allows them.

              - `BetaManagedAgentsWebFetchURLSourceAll object`

                Every URL from this source may be fetched. This is the default.

              - `BetaManagedAgentsWebFetchURLSourceNone object`

                This source contributes no URLs that may be fetched.

          - `allowed_domains: optional array of string`

          - `blocked_domains: optional array of string`

          - `max_content_tokens: optional number or null`

            format: int32

        - `BetaManagedAgentsWebSearchToolConfig object`

          Configuration for the `web_search` tool.

          - `type: "web_search"`

          - `enabled: boolean`

          - `name: "web_search"`

          - `permission_policy: BetaManagedAgentsAlwaysAllowPolicy or BetaManagedAgentsAlwaysAskPolicy or BetaManagedAgentsAutoPolicy`

            Permission policy for tool execution.

            - `BetaManagedAgentsAlwaysAllowPolicy object`

              Tool calls are automatically approved without user confirmation.

            - `BetaManagedAgentsAlwaysAskPolicy object`

              Tool calls require user confirmation before execution.

            - `BetaManagedAgentsAutoPolicy object`

              The server decides each tool call individually, based on the tool, its input, and the session content so far. A call judged safe evaluates to allow, and a call judged high-risk evaluates to deny. A call the server cannot judge evaluates to ask, or in some cases to deny, for example when the organization is out of credits or has reached a spend limit.

          - `allowed_domains: optional array of string`

          - `blocked_domains: optional array of string`

          - `user_location: optional BetaManagedAgentsUserLocation or null`

            Approximate user location for search result localization.

            - `type: "approximate"`

              Location precision. Only "approximate" is supported.

            - `city: optional string or null`

              City name.

              minLength: 1, maxLength: 255

            - `country: optional string or null`

              Two-letter ISO 3166-1 country code, uppercase.

              pattern: `^[A-Z]{2}$`

            - `region: optional string or null`

              Region or state name.

              minLength: 1, maxLength: 255

            - `timezone: optional string or null`

              IANA timezone identifier, e.g. "America/Los_Angeles".

              minLength: 1, maxLength: 255

      - `default_config: BetaManagedAgentsAgentToolsetDefaultConfig`

        Resolved default configuration for agent tools.

        - `enabled: boolean`

        - `permission_policy: BetaManagedAgentsAlwaysAllowPolicy or BetaManagedAgentsAlwaysAskPolicy or BetaManagedAgentsAutoPolicy`

          Permission policy for tool execution.

          - `BetaManagedAgentsAlwaysAllowPolicy object`

            Tool calls are automatically approved without user confirmation.

          - `BetaManagedAgentsAlwaysAskPolicy object`

            Tool calls require user confirmation before execution.

          - `BetaManagedAgentsAutoPolicy object`

            The server decides each tool call individually, based on the tool, its input, and the session content so far. A call judged safe evaluates to allow, and a call judged high-risk evaluates to deny. A call the server cannot judge evaluates to ask, or in some cases to deny, for example when the organization is out of credits or has reached a spend limit.

    - `BetaManagedAgentsMCPToolset object`

      - `type: "mcp_toolset"`

      - `configs: array of BetaManagedAgentsMCPToolConfig`

        - `enabled: boolean`

        - `name: string`

        - `permission_policy: BetaManagedAgentsAlwaysAllowPolicy or BetaManagedAgentsAlwaysAskPolicy or BetaManagedAgentsAutoPolicy`

          Permission policy for tool execution.

          - `BetaManagedAgentsAlwaysAllowPolicy object`

            Tool calls are automatically approved without user confirmation.

          - `BetaManagedAgentsAlwaysAskPolicy object`

            Tool calls require user confirmation before execution.

          - `BetaManagedAgentsAutoPolicy object`

            The server decides each tool call individually, based on the tool, its input, and the session content so far. A call judged safe evaluates to allow, and a call judged high-risk evaluates to deny. A call the server cannot judge evaluates to ask, or in some cases to deny, for example when the organization is out of credits or has reached a spend limit.

      - `default_config: BetaManagedAgentsMCPToolsetDefaultConfig`

        Resolved default configuration for all tools from an MCP server.

        - `enabled: boolean`

        - `permission_policy: BetaManagedAgentsAlwaysAllowPolicy or BetaManagedAgentsAlwaysAskPolicy or BetaManagedAgentsAutoPolicy`

          Permission policy for tool execution.

          - `BetaManagedAgentsAlwaysAllowPolicy object`

            Tool calls are automatically approved without user confirmation.

          - `BetaManagedAgentsAlwaysAskPolicy object`

            Tool calls require user confirmation before execution.

          - `BetaManagedAgentsAutoPolicy object`

            The server decides each tool call individually, based on the tool, its input, and the session content so far. A call judged safe evaluates to allow, and a call judged high-risk evaluates to deny. A call the server cannot judge evaluates to ask, or in some cases to deny, for example when the organization is out of credits or has reached a spend limit.

      - `mcp_server_name: string`

    - `BetaManagedAgentsCustomTool object`

      A custom tool as returned in API responses.

      - `type: "custom"`

      - `description: string`

      - `input_schema: BetaManagedAgentsCustomToolInputSchema`

        JSON Schema for custom tool input parameters.

        - `type: "object"`

        - `properties: optional map[unknown] or null`

        - `required: optional array of string or null`

      - `name: string`

      - `permission_policy: optional BetaManagedAgentsAlwaysAllowPolicy or BetaManagedAgentsAlwaysAskPolicy or BetaManagedAgentsAutoPolicy`

        Permission policy for this tool. May be absent when none was set, which is equivalent to `always_allow`.

        - `BetaManagedAgentsAlwaysAllowPolicy object`

          Tool calls are automatically approved without user confirmation.

        - `BetaManagedAgentsAlwaysAskPolicy object`

          Tool calls require user confirmation before execution.

        - `BetaManagedAgentsAutoPolicy object`

          The server decides each tool call individually, based on the tool, its input, and the session content so far. A call judged safe evaluates to allow, and a call judged high-risk evaluates to deny. A call the server cannot judge evaluates to ask, or in some cases to deny, for example when the organization is out of credits or has reached a spend limit.

    - `BetaManagedAgentsMemoryToolset20261030 object`

      The memory toolset of an agent, with every default filled in.

      - `type: "memory_toolset_20261030"`

      - `configs: array of BetaManagedAgentsMemoryToolConfig`

        The entries sent in the request, in the same order. Empty if the request sent none.

        - `type: BetaManagedAgentsMemoryToolName`

          The same value as `name`.

          - `"memory_list"`

          - `"memory_read"`

          - `"memory_search"`

          - `"memory_write"`

          - `"memory_str_replace"`

          - `"memory_append"`

          - `"memory_delete"`

        - `enabled: boolean`

        - `name: BetaManagedAgentsMemoryToolName`

          Memory tool identifier. `memory_list`, `memory_read`, and `memory_search` are read tools. `memory_write`, `memory_str_replace`, `memory_append`, and `memory_delete` are write tools.

        - `permission_policy: BetaManagedAgentsAlwaysAllowPolicy or BetaManagedAgentsAlwaysAskPolicy or BetaManagedAgentsAutoPolicy`

          Permission policy for tool execution.

          - `BetaManagedAgentsAlwaysAllowPolicy object`

            Tool calls are automatically approved without user confirmation.

          - `BetaManagedAgentsAlwaysAskPolicy object`

            Tool calls require user confirmation before execution.

          - `BetaManagedAgentsAutoPolicy object`

            The server decides each tool call individually, based on the tool, its input, and the session content so far. A call judged safe evaluates to allow, and a call judged high-risk evaluates to deny. A call the server cannot judge evaluates to ask, or in some cases to deny, for example when the organization is out of credits or has reached a spend limit.

      - `default_config: BetaManagedAgentsAgentToolsetDefaultConfig`

        Resolved default configuration for agent tools.

  - `updated_at: string`

    When this version was written.

    format: date-time

  - `version: number`

    The agent's current version. Starts at 1 and increments when an update changes the agent.

    format: int32

  - `execution_identity: optional BetaManagedAgentsBedrockExecutionIdentity or null`

    The IAM role that a session of this agent can take when its create-session request names no role (see the description of `execution_identity` on create session). Returned as an object: `{"type": "aws_role", "role_arn": "<role ARN>"}`. This field does not restrict the roles that the agent's sessions can use, because a create-session request can name another role. It is also not the execution role of the session's sandbox. The field is null only for an agent stored without a role, which no request can create.

    - `BetaManagedAgentsAWSRoleExecutionIdentity object`

      An AWS IAM role principal as returned in API responses.

      - `type: "aws_role"`

      - `role_arn: string`

        The IAM role's ARN.
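
The `url_sources` tool filters (`all`, `none`, `only`, `except`, or null) decide whose results can supply URLs to `web_fetch`. This sketch is a client-side reading of those rules rather than the server's logic; `tool_contributes_urls` and the tool name `lookup_docs` are hypothetical.

```bash
# Hypothetical helper: tool_contributes_urls FILTER_TYPE TOOL [LISTED_TOOL...]
# Succeeds when TOOL's results may contribute URLs under the given filter.
tool_contributes_urls() {
  local filter="$1" tool="$2" listed=no name
  shift 2

  # Names are matched exactly, so the comparison is case-sensitive.
  for name in "$@"; do
    if [ "$name" = "$tool" ]; then listed=yes; fi
  done

  case "$filter" in
    null | all) return 0 ;;             # an unset filter allows every tool
    none) return 1 ;;                   # no tool contributes
    only) [ "$listed" = yes ] ;;        # only the listed tools contribute
    except) [ "$listed" = no ] ;;       # every tool but the listed ones
    *) echo "unknown filter type: $filter" >&2; return 2 ;;
  esac
}

# `lookup_docs` is a hypothetical custom tool name.
if tool_contributes_urls only lookup_docs lookup_docs; then
  echo "URLs from lookup_docs may be fetched"
fi
```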

## Example

```bash
curl "https://bedrock.$AWS_REGION.amazonaws.com/anthropic/v1/agents/$AGENT_ID" \
    -H 'anthropic-version: 2026-10-21' \
    -H 'anthropic-beta: managed-agents-2026-04-01' \
    --aws-sigv4 "aws:amz:$AWS_REGION:bedrock" \
    --user "$AWS_ACCESS_KEY_ID:$AWS_SECRET_ACCESS_KEY" \
    -H "x-amz-security-token: $AWS_SESSION_TOKEN"
```
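
For scripts, the same request can be wrapped in a function that exits non-zero on HTTP errors. This minimal sketch assumes curl 7.75.0 or later (for `--aws-sigv4`) and that the session token header is needed only with temporary credentials; `get_agent` is a hypothetical helper name.

```bash
# Hypothetical helper: get_agent AGENT_ID
# Reads AWS_REGION, AWS_ACCESS_KEY_ID, AWS_SECRET_ACCESS_KEY, and
# (optionally) AWS_SESSION_TOKEN from the environment.
get_agent() {
  local url="https://bedrock.${AWS_REGION}.amazonaws.com/anthropic/v1/agents/$1"

  # Collect the curl arguments; --fail makes HTTP 4xx and 5xx responses an error.
  set -- --silent --show-error --fail \
    -H 'anthropic-version: 2026-10-21' \
    -H 'anthropic-beta: managed-agents-2026-04-01' \
    --aws-sigv4 "aws:amz:${AWS_REGION}:bedrock" \
    --user "${AWS_ACCESS_KEY_ID}:${AWS_SECRET_ACCESS_KEY}"

  # Assumption: only temporary credentials come with a session token.
  if [ -n "${AWS_SESSION_TOKEN:-}" ]; then
    set -- "$@" -H "x-amz-security-token: ${AWS_SESSION_TOKEN}"
  fi

  curl "$@" "$url"
}
```

Call it as `get_agent "$AGENT_ID" > agent.json` to save the response body.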

### Response (200)

```json
{
  "id": "agent_011CZkYpogX7uDKUyvBTophP",
  "archived_at": null,
  "created_at": "2026-03-15T10:00:00Z",
  "created_by": {
    "arn": "arn:aws:iam::111122223333:role/ExampleRole",
    "role_id": "AROAEXAMPLEID",
    "type": "role_actor"
  },
  "description": "A general-purpose starter agent.",
  "mcp_servers": [
    {
      "gateway_arn": "arn:aws:bedrock-agentcore:us-east-1:111122223333:gateway/example-gateway-a1b2c3d4e5",
      "name": "example-mcp",
      "type": "aws_agentcore_gateway"
    }
  ],
  "metadata": {
    "foo": "bar"
  },
  "model": {
    "id": "us.anthropic.claude-sonnet-5-5",
    "effort": {
      "type": "low"
    },
    "inference_geo": "inference_geo",
    "speed": "standard"
  },
  "multiagent": null,
  "name": "My First Agent",
  "resource_arn": null,
  "skills": [
    {
      "path": "/workspace/skills",
      "type": "sandbox_path"
    }
  ],
  "system": "You are a general-purpose agent that can research, write code, run commands, and use connected tools to complete the user's task end to end.",
  "tools": [
    {
      "configs": [],
      "default_config": {
        "enabled": true,
        "permission_policy": {
          "type": "always_ask"
        }
      },
      "type": "agent_toolset_20260401"
    },
    {
      "configs": [],
      "default_config": {
        "enabled": true,
        "permission_policy": {
          "type": "always_ask"
        }
      },
      "mcp_server_name": "example-mcp",
      "type": "mcp_toolset"
    }
  ],
  "type": "agent",
  "updated_at": "2026-03-15T10:00:00Z",
  "version": 1,
  "execution_identity": {
    "role_arn": "arn:aws:iam::111122223333:role/ExampleAgentRole",
    "type": "aws_role"
  }
}
```
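
To see which permission policy applies to a given tool in a response like this one, a `jq` filter can look for a per-tool entry first. This sketch assumes that `jq` is installed and that an entry in `configs` takes precedence over `default_config`; `tool_policy` and the `disabled` label are hypothetical.

```bash
# Hypothetical helper: tool_policy TOOL_NAME < agent.json
# Looks only at the agent_toolset_20260401 entry of `tools`.
# Assumption: a matching entry in `configs` overrides `default_config`.
# Prints the policy type, or "disabled" (a label local to this sketch) when the tool is off.
tool_policy() {
  jq -r --arg tool "$1" '
    .tools[]
    | select(.type == "agent_toolset_20260401")
    | ((.configs[] | select(.name == $tool)) // .default_config)
    | if .enabled then .permission_policy.type else "disabled" end
  '
}
```

With the sample response saved as `agent.json`, `configs` is empty, so `tool_policy bash < agent.json` falls back to the default and prints `always_ask`.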