---
title: Get Agent
url: https://platform.claude.com/docs/en/api/beta/agents/retrieve
---

# Get Agent

See the [Amazon Bedrock version](/docs/en/api/http/beta/bedrock/agents/retrieve.md) of this page.

**GET** `/v1/agents/{agent_id}`

Retrieves an agent by ID, at either its most recent version or a specific version.

## Path parameters

- `agent_id: string`

  Unique identifier of the agent to retrieve.

## Query parameters

- `version: optional number`

  Agent version. Omit for the most recent version. Must be at least 1 if specified.

  format: int32
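
A minimal sketch of how the path and query parameters might be combined into a request URL. `agent_url` is a hypothetical helper name, the host is taken from this page's curl example, and the check covers only the lower bound of 1 (not the int32 maximum).

```bash
# agent_url is a hypothetical helper, not part of the API.
# Usage: agent_url AGENT_ID [VERSION]
agent_url() {
  url="https://api.anthropic.com/v1/agents/$1"
  if [ -n "${2:-}" ]; then
    # Reject non-digits and leading zeros, which also rejects 0 and negatives.
    case "$2" in
      0* | *[!0-9]*)
        echo "version must be an integer >= 1" >&2
        return 1
        ;;
    esac
    url="$url?version=$2"
  fi
  printf '%s\n' "$url"
}

agent_url agent_011CZkYpogX7uDKUyvBTophP    # most recent version
agent_url agent_011CZkYpogX7uDKUyvBTophP 1  # pinned to version 1
```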

## Headers

- `"anthropic-version": optional string`

  The version of the Claude API you want to use.

  Read more about [versioning and our version history](https://platform.claude.com/docs/en/api/versioning?sdk=http).

- `"anthropic-beta": optional array of AnthropicBeta`

  This endpoint is in beta: requests must send `managed-agents-2026-04-01` in this header.

  - `string`

  - `"computer-use-2024-10-22"`

  - `"computer-use-2025-01-24"`

  - `"output-128k-2025-02-19"`

  - `"mcp-client-2025-04-04"`

  - `"mcp-client-2025-11-20"`

  - `"dev-full-thinking-2025-05-14"`

  - `"interleaved-thinking-2025-05-14"`

  - `"code-execution-2025-05-22"`

  - `"context-1m-2025-08-07"`

  - `"context-management-2025-06-27"`

  - `"model-context-window-exceeded-2025-08-26"`

  - `"fast-mode-2026-02-01"`

  - `"output-300k-2026-03-24"`

  - `"user-profiles-2026-03-24"`

  - `"user-profiles-2026-08-18"`

  - `"user-profiles-2026-09-04"`

  - `"advisor-tool-2026-03-01"`

  - `"managed-agents-2026-04-01"`

  - `"dreaming-2026-04-21"`

  - `"thinking-token-count-2026-05-13"`

  - `"server-side-fallback-2026-06-01"`

  - `"server-side-fallback-2026-07-01"`

  - `"fallback-credit-2026-06-01"`

  - `"fallback-credit-2026-07-01"`

  - `"agent-memory-2026-07-22"`

  - `"mid-conversation-tool-changes-2026-07-01"`

  - `"compact-2026-01-12"`

  - `"computer-use-2025-11-24"`

  - `"mcp-tunnels-2026-06-22"`

  - `"structured-outputs-2025-11-13"`

  - `"task-budgets-2026-03-13"`

  - `"thinking-display-updates-2026-08-18"`

  - `"mid-conversation-output-config-2026-07-01"`

  - `"thinking-binding-controls-2026-08-01"`

  - `"mid-conversation-system-clear-at-2026-08-21"`

  - `"compact-2026-09-04"`

  - `"inline-tools-2026-09-15"`

  - `"mcp-client-2026-09-15"`

  - `"ce-plugins-2026-09-01"`

  - `"spend-limit-reads-2026-09-26"`

  - `"telemetry-destinations-2026-08-11"`

  - `"webhooks-2026-10-07"`

  - `"admin-user-sign-out-2026-10-08"`

  - `"message-threads-2026-08-12"`

  - `"analytics-usage-cost-2026-08-24"`

  - `"experimental-claude-tag-2026-10-21"`

  - `"admin-ip-allowlist-2026-10-22"`

  - `"ce-claude-code-managed-settings-2026-10-06"`

  - `"ce-connectors-2026-09-16"`

  - `"ce-project-tags-2026-10-09"`

  - `"efs-2026-10-01"`

  - `"google-managed-data-controls-2026-09-01"`

  - `"mcp-client-2026-11-21"`

  - `"platform-efs-attestation-2026-11-05"`

  - `"resumption-2026-10-08"`

  - `"thinking-display-titles-2026-12-01"`

  - `"user-profiles-billing-2026-10-01"`

- `"anthropic-workspace-id": optional string`

  Optional header to select the Workspace for this request. The value is a Workspace ID (for example, `wrkspc_011CZkZaBF1tNoB5wlCeusgy`).

  Only needed for credentials that can act on more than one Workspace. A credential that belongs to a specific Workspace may omit it; if sent, it must match that Workspace.
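
The header rules above can be sketched as a small helper that always sends the required beta and adds the Workspace header only when an ID is given. `agent_headers` is a hypothetical name, the version date comes from this page's curl example, and joining several beta values with commas is an assumption.

```bash
# agent_headers is a hypothetical helper that prints one header per line.
# Usage: agent_headers WORKSPACE_ID [EXTRA_BETA...]  (pass "" to omit the Workspace)
agent_headers() {
  workspace="$1"
  shift
  betas="managed-agents-2026-04-01"  # required for this endpoint
  for beta in "$@"; do
    betas="$betas,$beta"  # assumption: multiple betas are comma-separated
  done
  echo "anthropic-version: 2026-10-21"
  echo "anthropic-beta: $betas"
  if [ -n "$workspace" ]; then
    echo "anthropic-workspace-id: $workspace"
  fi
}

agent_headers ""                                 # credential tied to one Workspace
agent_headers wrkspc_011CZkZaBF1tNoB5wlCeusgy    # multi-Workspace credential
```

The output can be saved to a file and passed to curl (7.55.0 or later) with `-H @headers.txt`. Authentication headers are not included.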

## Returns

- `BetaManagedAgentsAgent object`

  A Managed Agents `agent`.

  - `type: "agent"`

  - `id: string`

  - `archived_at: string or null`

    When the agent was archived. Null if not archived.

    format: date-time

  - `created_at: string`

    When the agent was created, as an RFC 3339 timestamp.

    format: date-time

  - `description: string or null`

  - `execution_identity: BetaManagedAgentsExecutionIdentity`

    Execution principal for runs of this agent. Always present; `{"type": "service_account"}` when runs carry no customer-named principal.

    - `BetaManagedAgentsAWSRoleExecutionIdentity object`

      An AWS IAM role principal as returned in API responses.

      - `type: "aws_role"`

      - `role_arn: string`

        The IAM role's ARN.

    - `BetaManagedAgentsServiceAccountExecutionIdentity object`

      The Anthropic-managed service account as returned in API responses.

      - `type: "service_account"`

  - `mcp_servers: array of BetaManagedAgentsMCPServerURLDefinition`

    - `type: "url"`

    - `name: string`

    - `url: string`

  - `metadata: map[string]`

  - `model: BetaManagedAgentsModelConfig`

    Model identifier and configuration.

    - `id: BetaManagedAgentsModel`

      The model that powers the agent.

      See [models](https://docs.anthropic.com/en/docs/models-overview) for additional details and options.

      - `"claude-opus-5-6"`

        Powerful intelligence for coding, knowledge work, and long-running agents

      - `"claude-sonnet-5-6"`

        Efficient model for coding and agents

      - `"claude-fable-5-2"`

        Built for the most ambitious work in coding, enterprise workflows, and the sciences

      - `"claude-haiku-5-5"`

        Fastest model for high-volume, real-time tasks

      - `"claude-sonnet-5-5"`

        Efficient model for coding and agents

      - `"claude-opus-5-5"`

        Powerful intelligence for coding, knowledge work, and long-running agents

      - `"claude-fable-5-1"`

        Frontier intelligence for ambitious tasks across coding, scientific discovery, and enterprise workflows

      - `"claude-sonnet-5"`

        Efficient model for coding and agents

      - `"claude-fable-5"`

        Next generation of intelligence for the hardest knowledge work and coding problems

      - `"claude-opus-5"`

        Powerful intelligence for long-running agents and coding

      - `"claude-opus-4-8"`

        Powerful intelligence for long-running agents and coding

      - `"claude-opus-4-7"`

        Powerful intelligence for long-running agents and coding

      - `"claude-opus-4-6"`

        Powerful intelligence for long-running agents and coding

      - `"claude-sonnet-4-6"`

        Best combination of speed and intelligence

      - `"claude-haiku-4-5"`

      - `"claude-haiku-4-5-20251001"`

      - `"claude-opus-4-5"`

        **Deprecated**: Will reach end-of-life on January 22, 2027. Please migrate to `claude-opus-5-5`. See [model deprecations](https://docs.anthropic.com/en/docs/resources/model-deprecations) for more information.

        Powerful intelligence for long-running agents and coding

      - `"claude-opus-4-5-20251101"`

        **Deprecated**: Will reach end-of-life on January 22, 2027. Please migrate to `claude-opus-5-5`. See [model deprecations](https://docs.anthropic.com/en/docs/resources/model-deprecations) for more information.

        Powerful intelligence for long-running agents and coding

      - `string`

    - `effort: optional BetaManagedAgentsEffortLow or BetaManagedAgentsEffortMedium or BetaManagedAgentsEffortHigh or 2 more`

      How hard Claude works on each inference call. One of `low`, `medium`, `high`, `xhigh`, `max`. Always present; resolved to the per-model default at save time when not supplied.

      - `BetaManagedAgentsEffortLow object`

        Low effort. Favors latency over reasoning depth.

        - `type: "low"`

      - `BetaManagedAgentsEffortMedium object`

        Medium effort. Balances latency and reasoning depth.

        - `type: "medium"`

      - `BetaManagedAgentsEffortHigh object`

        High effort. Favors reasoning depth.

        - `type: "high"`

      - `BetaManagedAgentsEffortXHigh object`

        Extra-high effort. Not all models accept this level.

        - `type: "xhigh"`

      - `BetaManagedAgentsEffortMax object`

        Maximum effort. Favors reasoning depth over latency.

        - `type: "max"`

    - `inference_geo: optional string`

      Geographic region for model inference. When unset, requests fall back to the Workspace's `default_inference_geo`.

    - `speed: optional "standard" or "fast"`

      Inference speed mode. `fast` provides significantly faster output token generation at premium pricing. Defaults to `standard`. Not all models support `fast`; invalid combinations are rejected at create time.

      - `"standard"`

      - `"fast"`

  - `multiagent: BetaManagedAgentsMultiagent or null`

    Multiagent orchestration configuration. Null when the agent is single-threaded.

    - `BetaManagedAgentsMultiagentCoordinator object`

      Resolved coordinator topology with a concrete agent roster.

      - `type: "coordinator"`

      - `agents: array of BetaManagedAgentsAgentReference or BetaManagedAgentsAdvisor`

        Agents the coordinator may spawn as session threads, each resolved to a specific version.

        - `BetaManagedAgentsAgentReference object`

          A resolved agent reference with a concrete version.

          - `type: "agent"`

          - `id: string`

          - `version: number`

            format: int32

        - `BetaManagedAgentsAdvisor object`

          Platform advisor roster entry: a model the session's primary thread may consult mid-turn.

          - `type: "advisor"`

          - `model: string`

            The advisor model ID.

    - `BetaManagedAgentsMultiagent20261001 object`

      Resolved multiagent configuration with three members (`advisor`, `subagents`, and `workflows`), each enabled or disabled independently.

      - `type: "multiagent_20261001"`

      - `advisor: BetaManagedAgentsMultiagentAdvisor`

        Whether the session's primary thread can consult an advisor model.

        - `BetaManagedAgentsMultiagentAdvisorEnabled object`

          The session's primary thread can consult `model` mid-turn.

          - `type: "enabled"`

          - `model: string`

            The advisor model ID.

        - `BetaManagedAgentsMultiagentAdvisorDisabled object`

          The agent has no advisor.

          - `type: "disabled"`

      - `subagents: BetaManagedAgentsMultiagentSubagents`

        Whether the agent can spawn session threads.

        - `BetaManagedAgentsMultiagentSubagentsEnabled object`

          The agent can spawn session threads.

          - `type: "enabled"`

          - `inline_agents: BetaManagedAgentsMultiagentInlineAgents`

            Whether the agent can define inline (unsaved) agents when it spawns session threads.

            - `BetaManagedAgentsMultiagentInlineAgentsEnabled object`

              The agent can define inline agents.

              - `type: "enabled"`

            - `BetaManagedAgentsMultiagentInlineAgentsDisabled object`

              The agent cannot define inline agents.

              - `type: "disabled"`

          - `predefined_agents: array of BetaManagedAgentsAgentReference`

            Saved agents that this agent can spawn as session threads, each resolved to a specific version.

            - `type: "agent"`

            - `id: string`

            - `version: number`

              format: int32

        - `BetaManagedAgentsMultiagentSubagentsDisabled object`

          The agent cannot spawn session threads.

          - `type: "disabled"`

      - `workflows: BetaManagedAgentsMultiagentWorkflows`

        Whether the agent can start workflow runs.

        - `BetaManagedAgentsMultiagentWorkflowsEnabled object`

          The agent can start workflow runs.

          - `type: "enabled"`

          - `inline_agents: BetaManagedAgentsMultiagentInlineAgents`

            Whether a run's plan can define inline (unsaved) agents.

          - `predefined_agents: array of BetaManagedAgentsAgentReference`

            Saved agents that a run's plan can use, each resolved to a specific version.

            - `type: "agent"`

            - `id: string`

            - `version: number`

              format: int32

        - `BetaManagedAgentsMultiagentWorkflowsDisabled object`

          The agent cannot start workflow runs.

          - `type: "disabled"`

  - `name: string`

  - `skills: array of BetaManagedAgentsAnthropicSkill or BetaManagedAgentsCustomSkill`

    - `BetaManagedAgentsAnthropicSkill object`

      A resolved Anthropic-managed skill.

      - `type: "anthropic"`

      - `skill_id: string`

      - `version: string`

    - `BetaManagedAgentsCustomSkill object`

      A resolved user-created custom skill.

      - `type: "custom"`

      - `skill_id: string`

      - `version: string`

  - `system: string or null`

  - `tools: array of BetaManagedAgentsAgentToolset20260401 or BetaManagedAgentsMCPToolset or BetaManagedAgentsCustomTool`

    - `BetaManagedAgentsAgentToolset20260401 object`

      - `type: "agent_toolset_20260401"`

      - `configs: array of BetaManagedAgentsAgentToolConfig`

        - `BetaManagedAgentsBashToolConfig object`

          Configuration for the bash tool.

          - `type: "bash"`

          - `enabled: boolean`

          - `name: "bash"`

          - `permission_policy: BetaManagedAgentsAlwaysAllowPolicy or BetaManagedAgentsAlwaysAskPolicy or BetaManagedAgentsAutoPolicy`

            Permission policy for tool execution.

            - `BetaManagedAgentsAlwaysAllowPolicy object`

              Tool calls are automatically approved without user confirmation.

              - `type: "always_allow"`

            - `BetaManagedAgentsAlwaysAskPolicy object`

              Tool calls require user confirmation before execution.

              - `type: "always_ask"`

            - `BetaManagedAgentsAutoPolicy object`

              The server decides each tool call individually. Based on the tool, its input, and the session content so far, it judges whether the call is safe to execute or high-risk: safe calls evaluate to allow, and high-risk calls evaluate to deny. A call the server cannot judge evaluates to ask or, for some causes (for example, when the organization is out of credits or has reached a spend limit), to deny.

              - `type: "auto"`

        - `BetaManagedAgentsEditToolConfig object`

          Configuration for the edit tool.

          - `type: "edit"`

          - `enabled: boolean`

          - `name: "edit"`

          - `permission_policy: BetaManagedAgentsAlwaysAllowPolicy or BetaManagedAgentsAlwaysAskPolicy or BetaManagedAgentsAutoPolicy`

            Permission policy for tool execution.

            - `BetaManagedAgentsAlwaysAllowPolicy object`

              Tool calls are automatically approved without user confirmation.

            - `BetaManagedAgentsAlwaysAskPolicy object`

              Tool calls require user confirmation before execution.

            - `BetaManagedAgentsAutoPolicy object`

              The server decides each tool call individually. Based on the tool, its input, and the session content so far, it judges whether the call is safe to execute or high-risk: safe calls evaluate to allow, and high-risk calls evaluate to deny. A call the server cannot judge evaluates to ask or, for some causes (for example, when the organization is out of credits or has reached a spend limit), to deny.

        - `BetaManagedAgentsReadToolConfig object`

          Configuration for the read tool.

          - `type: "read"`

          - `enabled: boolean`

          - `name: "read"`

          - `permission_policy: BetaManagedAgentsAlwaysAllowPolicy or BetaManagedAgentsAlwaysAskPolicy or BetaManagedAgentsAutoPolicy`

            Permission policy for tool execution.

            - `BetaManagedAgentsAlwaysAllowPolicy object`

              Tool calls are automatically approved without user confirmation.

            - `BetaManagedAgentsAlwaysAskPolicy object`

              Tool calls require user confirmation before execution.

            - `BetaManagedAgentsAutoPolicy object`

              The server decides each tool call individually. Based on the tool, its input, and the session content so far, it judges whether the call is safe to execute or high-risk: safe calls evaluate to allow, and high-risk calls evaluate to deny. A call the server cannot judge evaluates to ask or, for some causes (for example, when the organization is out of credits or has reached a spend limit), to deny.

        - `BetaManagedAgentsWriteToolConfig object`

          Configuration for the write tool.

          - `type: "write"`

          - `enabled: boolean`

          - `name: "write"`

          - `permission_policy: BetaManagedAgentsAlwaysAllowPolicy or BetaManagedAgentsAlwaysAskPolicy or BetaManagedAgentsAutoPolicy`

            Permission policy for tool execution.

            - `BetaManagedAgentsAlwaysAllowPolicy object`

              Tool calls are automatically approved without user confirmation.

            - `BetaManagedAgentsAlwaysAskPolicy object`

              Tool calls require user confirmation before execution.

            - `BetaManagedAgentsAutoPolicy object`

              The server decides each tool call individually. Based on the tool, its input, and the session content so far, it judges whether the call is safe to execute or high-risk: safe calls evaluate to allow, and high-risk calls evaluate to deny. A call the server cannot judge evaluates to ask or, for some causes (for example, when the organization is out of credits or has reached a spend limit), to deny.

        - `BetaManagedAgentsGlobToolConfig object`

          Configuration for the glob tool.

          - `type: "glob"`

          - `enabled: boolean`

          - `name: "glob"`

          - `permission_policy: BetaManagedAgentsAlwaysAllowPolicy or BetaManagedAgentsAlwaysAskPolicy or BetaManagedAgentsAutoPolicy`

            Permission policy for tool execution.

            - `BetaManagedAgentsAlwaysAllowPolicy object`

              Tool calls are automatically approved without user confirmation.

            - `BetaManagedAgentsAlwaysAskPolicy object`

              Tool calls require user confirmation before execution.

            - `BetaManagedAgentsAutoPolicy object`

              The server decides each tool call individually. Based on the tool, its input, and the session content so far, it judges whether the call is safe to execute or high-risk: safe calls evaluate to allow, and high-risk calls evaluate to deny. A call the server cannot judge evaluates to ask or, for some causes (for example, when the organization is out of credits or has reached a spend limit), to deny.

        - `BetaManagedAgentsGrepToolConfig object`

          Configuration for the grep tool.

          - `type: "grep"`

          - `enabled: boolean`

          - `name: "grep"`

          - `permission_policy: BetaManagedAgentsAlwaysAllowPolicy or BetaManagedAgentsAlwaysAskPolicy or BetaManagedAgentsAutoPolicy`

            Permission policy for tool execution.

            - `BetaManagedAgentsAlwaysAllowPolicy object`

              Tool calls are automatically approved without user confirmation.

            - `BetaManagedAgentsAlwaysAskPolicy object`

              Tool calls require user confirmation before execution.

            - `BetaManagedAgentsAutoPolicy object`

              The server decides each tool call individually. Based on the tool, its input, and the session content so far, it judges whether the call is safe to execute or high-risk: safe calls evaluate to allow, and high-risk calls evaluate to deny. A call the server cannot judge evaluates to ask or, for some causes (for example, when the organization is out of credits or has reached a spend limit), to deny.

        - `BetaManagedAgentsWebFetchToolConfig object`

          Configuration for the `web_fetch` tool.

          - `type: "web_fetch"`

          - `enabled: boolean`

          - `name: "web_fetch"`

          - `permission_policy: BetaManagedAgentsAlwaysAllowPolicy or BetaManagedAgentsAlwaysAskPolicy or BetaManagedAgentsAutoPolicy`

            Permission policy for tool execution.

            - `BetaManagedAgentsAlwaysAllowPolicy object`

              Tool calls are automatically approved without user confirmation.

            - `BetaManagedAgentsAlwaysAskPolicy object`

              Tool calls require user confirmation before execution.

            - `BetaManagedAgentsAutoPolicy object`

              The server decides each tool call individually. Based on the tool, its input, and the session content so far, it judges whether the call is safe to execute or high-risk: safe calls evaluate to allow, and high-risk calls evaluate to deny. A call the server cannot judge evaluates to ask or, for some causes (for example, when the organization is out of credits or has reached a spend limit), to deny.

          - `url_sources: BetaManagedAgentsWebFetchURLSources or null`

            Which sources contribute URLs the tool may fetch, always in the object form. Null when not set, which allows every source.

            - `client_tool_results: BetaManagedAgentsWebFetchURLSourceToolFilter or null`

              Which custom tools' results contribute URLs that may be fetched. Null when not set, which allows every custom tool's results.

              - `BetaManagedAgentsWebFetchURLSourceAll object`

                Every URL from this source may be fetched. This is the default.

                - `type: "all"`

              - `BetaManagedAgentsWebFetchURLSourceNone object`

                This source contributes no URLs that may be fetched.

                - `type: "none"`

              - `BetaManagedAgentsWebFetchURLSourceOnly object`

                Only the named tools' results contribute URLs that may be fetched.

                - `type: "only"`

                - `tools: array of BetaManagedAgentsWebFetchURLSourceToolReference`

                  The tools whose results contribute. Between 1 and 128 entries, each with a unique name. An empty list is rejected; use the `none` type to allow no tool's results.

                  - `type: "tool_reference"`

                    Must be `"tool_reference"`.

                  - `name: string`

                    Name of the tool. Matched exactly and case-sensitively.

                    minLength: 1, maxLength: 128

              - `BetaManagedAgentsWebFetchURLSourceExcept object`

                Every tool's results contribute URLs that may be fetched, except the named tools' results.

                - `type: "except"`

                - `tools: array of BetaManagedAgentsWebFetchURLSourceToolReference`

                  The tools whose results do not contribute. Between 1 and 128 entries, each with a unique name. An empty list is rejected; use the `all` type to exclude no tool's results.

                  - `type: "tool_reference"`

                    Must be `"tool_reference"`.

                  - `name: string`

                    Name of the tool. Matched exactly and case-sensitively.

                    minLength: 1, maxLength: 128

            - `server_tool_results: BetaManagedAgentsWebFetchURLSourceToolFilter or null`

              Which of the `web_search` and `web_fetch` tools' results contribute URLs that may be fetched. Null when not set, which allows both.

            - `user_input: BetaManagedAgentsWebFetchURLSourceUserInput or null`

              Whether URLs in the text of user messages may be fetched. Null when not set, which allows them.

              - `BetaManagedAgentsWebFetchURLSourceAll object`

                Every URL from this source may be fetched. This is the default.

              - `BetaManagedAgentsWebFetchURLSourceNone object`

                This source contributes no URLs that may be fetched.

          - `allowed_domains: optional array of string`

          - `blocked_domains: optional array of string`

          - `max_content_tokens: optional number or null`

            format: int32

        - `BetaManagedAgentsWebSearchToolConfig object`

          Configuration for the `web_search` tool.

          - `type: "web_search"`

          - `enabled: boolean`

          - `name: "web_search"`

          - `permission_policy: BetaManagedAgentsAlwaysAllowPolicy or BetaManagedAgentsAlwaysAskPolicy or BetaManagedAgentsAutoPolicy`

            Permission policy for tool execution.

            - `BetaManagedAgentsAlwaysAllowPolicy object`

              Tool calls are automatically approved without user confirmation.

            - `BetaManagedAgentsAlwaysAskPolicy object`

              Tool calls require user confirmation before execution.

            - `BetaManagedAgentsAutoPolicy object`

              The server decides each tool call individually. Based on the tool, its input, and the session content so far, it judges whether the call is safe to execute or high-risk: safe calls evaluate to allow, and high-risk calls evaluate to deny. A call the server cannot judge evaluates to ask or, for some causes (for example, when the organization is out of credits or has reached a spend limit), to deny.

          - `allowed_domains: optional array of string`

          - `blocked_domains: optional array of string`

          - `user_location: optional BetaManagedAgentsUserLocation or null`

            Approximate user location for search result localization.

            - `type: "approximate"`

              Location precision. Only "approximate" is supported.

            - `city: optional string or null`

              City name.

              minLength: 1, maxLength: 255

            - `country: optional string or null`

              Two-letter ISO 3166-1 country code, uppercase.

              pattern: ^[A-Z]{2}$

            - `region: optional string or null`

              Region or state name.

              minLength: 1, maxLength: 255

            - `timezone: optional string or null`

              IANA timezone identifier, e.g. "America/Los_Angeles".

              minLength: 1, maxLength: 255

      - `default_config: BetaManagedAgentsAgentToolsetDefaultConfig`

        Resolved default configuration for agent tools.

        - `enabled: boolean`

        - `permission_policy: BetaManagedAgentsAlwaysAllowPolicy or BetaManagedAgentsAlwaysAskPolicy or BetaManagedAgentsAutoPolicy`

          Permission policy for tool execution.

          - `BetaManagedAgentsAlwaysAllowPolicy object`

            Tool calls are automatically approved without user confirmation.

          - `BetaManagedAgentsAlwaysAskPolicy object`

            Tool calls require user confirmation before execution.

          - `BetaManagedAgentsAutoPolicy object`

            The server decides each tool call individually. Based on the tool, its input, and the session content so far, it judges whether the call is safe to execute or high-risk: safe calls evaluate to allow, and high-risk calls evaluate to deny. A call the server cannot judge evaluates to ask or, for some causes (for example, when the organization is out of credits or has reached a spend limit), to deny.

    - `BetaManagedAgentsMCPToolset object`

      - `type: "mcp_toolset"`

      - `configs: array of BetaManagedAgentsMCPToolConfig`

        - `enabled: boolean`

        - `name: string`

        - `permission_policy: BetaManagedAgentsAlwaysAllowPolicy or BetaManagedAgentsAlwaysAskPolicy or BetaManagedAgentsAutoPolicy`

          Permission policy for tool execution.

          - `BetaManagedAgentsAlwaysAllowPolicy object`

            Tool calls are automatically approved without user confirmation.

          - `BetaManagedAgentsAlwaysAskPolicy object`

            Tool calls require user confirmation before execution.

          - `BetaManagedAgentsAutoPolicy object`

            The server decides each tool call individually. Based on the tool, its input, and the session content so far, it judges whether the call is safe to execute or high-risk: safe calls evaluate to allow, and high-risk calls evaluate to deny. A call the server cannot judge evaluates to ask or, for some causes (for example, when the organization is out of credits or has reached a spend limit), to deny.

      - `default_config: BetaManagedAgentsMCPToolsetDefaultConfig`

        Resolved default configuration for all tools from an MCP server.

        - `enabled: boolean`

        - `permission_policy: BetaManagedAgentsAlwaysAllowPolicy or BetaManagedAgentsAlwaysAskPolicy or BetaManagedAgentsAutoPolicy`

          Permission policy for tool execution.

          - `BetaManagedAgentsAlwaysAllowPolicy object`

            Tool calls are automatically approved without user confirmation.

          - `BetaManagedAgentsAlwaysAskPolicy object`

            Tool calls require user confirmation before execution.

          - `BetaManagedAgentsAutoPolicy object`

            The server decides each tool call individually. Based on the tool, its input, and the session content so far, it judges whether the call is safe to execute or high-risk: safe calls evaluate to allow, and high-risk calls evaluate to deny. A call the server cannot judge evaluates to ask or, for some causes (for example, when the organization is out of credits or has reached a spend limit), to deny.

      - `mcp_server_name: string`

    - `BetaManagedAgentsCustomTool object`

      A custom tool as returned in API responses.

      - `type: "custom"`

      - `description: string`

      - `input_schema: BetaManagedAgentsCustomToolInputSchema`

        JSON Schema for custom tool input parameters.

        - `type: "object"`

        - `properties: optional map[unknown] or null`

        - `required: optional array of string or null`

      - `name: string`

      - `permission_policy: optional BetaManagedAgentsAlwaysAllowPolicy or BetaManagedAgentsAlwaysAskPolicy or BetaManagedAgentsAutoPolicy`

        Permission policy for this tool. May be absent when none was set, in which case the policy is `always_allow`.

        - `BetaManagedAgentsAlwaysAllowPolicy object`

          Tool calls are automatically approved without user confirmation.

        - `BetaManagedAgentsAlwaysAskPolicy object`

          Tool calls require user confirmation before execution.

        - `BetaManagedAgentsAutoPolicy object`

          The server decides each tool call individually. Based on the tool, its input, and the session content so far, it judges whether the call is safe to execute or high-risk: safe calls evaluate to allow, and high-risk calls evaluate to deny. A call the server cannot judge evaluates to ask or, for some causes (for example, when the organization is out of credits or has reached a spend limit), to deny.

  - `updated_at: string`

    When the agent was last updated, as an RFC 3339 timestamp.

    format: date-time

  - `version: number`

    The agent's current version. Starts at 1 and increments when the agent is modified.

    format: int32
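
Two rules in the schema above decide what a tool may do: the `url_sources` tool filters for `web_fetch` and the `permission_policy` types. This sketch restates them as client-side logic for reading a response; it is not the server's implementation. `source_allows` and `possible_outcomes` are hypothetical helper names, and passing the word `null` for an unset filter is a convention of the sketch.

```bash
# source_allows (hypothetical) succeeds if TOOL's results contribute fetchable URLs.
# Usage: source_allows FILTER_TYPE TOOL [NAME_IN_TOOLS_LIST...]
source_allows() {
  filter="$1"
  tool="$2"
  shift 2
  listed=no
  for name in "$@"; do
    # Names are compared exactly, so case matters.
    if [ "$name" = "$tool" ]; then listed=yes; fi
  done
  case "$filter" in
    null | all) return 0 ;;          # an unset filter behaves like "all"
    none) return 1 ;;
    only) [ "$listed" = yes ] ;;
    except) [ "$listed" = no ] ;;
    *) echo "unknown filter: $filter" >&2; return 2 ;;
  esac
}

# possible_outcomes (hypothetical) prints the outcomes a policy type can produce.
# An empty argument models a custom tool with no policy set (always_allow).
possible_outcomes() {
  case "${1:-always_allow}" in
    always_allow) echo "allow" ;;
    always_ask) echo "ask" ;;
    auto) echo "allow deny ask" ;;   # chosen per call by the server
    *) echo "unknown policy: $1" >&2; return 2 ;;
  esac
}

if source_allows only web_search web_search; then echo "web_search: allowed"; fi
if ! source_allows except web_fetch web_fetch; then echo "web_fetch: excluded"; fi
possible_outcomes auto
```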

## Example

```bash
curl "https://api.anthropic.com/v1/agents/$AGENT_ID" \
    -H 'anthropic-version: 2026-10-21' \
    -H 'anthropic-beta: managed-agents-2026-04-01' \
    -H "Authorization: Bearer $ANTHROPIC_API_KEY"
```
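
Because versions start at 1 and increment on each modification, the same request with a `version` query parameter can be looped to save an agent's history. This is a sketch; `fetch_versions` and the output file names are hypothetical.

```bash
# fetch_versions (hypothetical) saves versions 1..LATEST to agent-v<N>.json.
# Requires AGENT_ID and ANTHROPIC_API_KEY to be set.
fetch_versions() {
  latest="$1"
  v=1
  while [ "$v" -le "$latest" ]; do
    # --fail makes curl exit non-zero on HTTP errors, which stops the loop.
    curl --fail --silent --show-error \
        "https://api.anthropic.com/v1/agents/$AGENT_ID?version=$v" \
        -H 'anthropic-version: 2026-10-21' \
        -H 'anthropic-beta: managed-agents-2026-04-01' \
        -H "Authorization: Bearer $ANTHROPIC_API_KEY" \
        --output "agent-v$v.json" || return 1
    v=$((v + 1))
  done
}
```

For example, `fetch_versions 3` would request versions 1, 2, and 3 in order.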

### Response (200)

```json
{
  "id": "agent_011CZkYpogX7uDKUyvBTophP",
  "archived_at": null,
  "created_at": "2026-03-15T10:00:00Z",
  "description": "A general-purpose starter agent.",
  "execution_identity": {
    "type": "service_account"
  },
  "mcp_servers": [
    {
      "name": "example-mcp",
      "type": "url",
      "url": "https://example-server.modelcontextprotocol.io/sse"
    }
  ],
  "metadata": {
    "foo": "bar"
  },
  "model": {
    "id": "claude-opus-5-5",
    "effort": {
      "type": "low"
    },
    "inference_geo": "inference_geo",
    "speed": "standard"
  },
  "multiagent": null,
  "name": "My First Agent",
  "skills": [
    {
      "skill_id": "xlsx",
      "type": "anthropic",
      "version": "1"
    },
    {
      "skill_id": "skill_011CZkZFNu9hAbo3jZPRgTmx",
      "type": "custom",
      "version": "2"
    }
  ],
  "system": "You are a general-purpose agent that can research, write code, run commands, and use connected tools to complete the user's task end to end.",
  "tools": [
    {
      "configs": [],
      "default_config": {
        "enabled": true,
        "permission_policy": {
          "type": "always_ask"
        }
      },
      "type": "agent_toolset_20260401"
    }
  ],
  "type": "agent",
  "updated_at": "2026-03-15T10:00:00Z",
  "version": 1
}
```
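
A sketch of reading the nullable and union-typed fields of this response, assuming `jq` is installed. `summarize_agent` is a hypothetical helper, and the input is a trimmed copy of the response above. For toolsets it reports only `default_config` and ignores per-tool entries in `configs`.

```bash
# summarize_agent (hypothetical) reads an agent object on stdin. Assumes jq.
# Custom tools carry their own optional policy; toolsets use default_config.
summarize_agent() {
  jq -r '
    def default_policy:
      if .type == "custom" then (.permission_policy.type // "always_allow")
      else .default_config.permission_policy.type end;
    "\(.name) (version \(.version))",
    "model: \(.model.id)",
    "archived: \(.archived_at != null)",
    "multiagent: \(.multiagent.type // "none")",
    (.tools[] | "\(.type): \(default_policy)")
  '
}

summarize_agent <<'JSON'
{
  "name": "My First Agent",
  "version": 1,
  "archived_at": null,
  "multiagent": null,
  "model": {"id": "claude-opus-5-5"},
  "tools": [
    {
      "type": "agent_toolset_20260401",
      "configs": [],
      "default_config": {"enabled": true, "permission_policy": {"type": "always_ask"}}
    }
  ]
}
JSON
```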

## Example (Claude Platform on AWS)

```bash
curl "https://aws-external-anthropic.$AWS_REGION.api.aws/v1/agents/$AGENT_ID" \
    -H 'anthropic-version: 2026-10-21' \
    -H 'anthropic-beta: managed-agents-2026-04-01' \
    --aws-sigv4 "aws:amz:$AWS_REGION:aws-external-anthropic" \
    --user "$AWS_ACCESS_KEY_ID:$AWS_SECRET_ACCESS_KEY" \
    -H "x-amz-security-token: $AWS_SESSION_TOKEN" \
    -H "anthropic-workspace-id: $ANTHROPIC_AWS_WORKSPACE_ID"
```

## Example (Google Cloud, Anthropic managed)

```bash
curl "https://claude.googleapis.com/v1/projects/$ANTHROPIC_GOOGLE_CLOUD_PROJECT/locations/global/workspaces/$ANTHROPIC_GOOGLE_CLOUD_WORKSPACE_ID/invoke/v1/agents/$AGENT_ID" \
    -H 'anthropic-version: 2026-10-21' \
    -H 'anthropic-beta: managed-agents-2026-04-01' \
    -H "Authorization: Bearer $(gcloud auth application-default print-access-token)"
```
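
The three example URLs on this page share the `/v1/agents/{agent_id}` suffix and differ only in their base. A minimal sketch that selects the base per platform; `base_url` and the platform labels are hypothetical, and each platform still needs its own authentication options.

```bash
# base_url (hypothetical) prints the URL prefix that precedes /v1/agents/...
# The labels anthropic, aws, and gcp are illustrative, not API values.
base_url() {
  case "$1" in
    anthropic)
      echo "https://api.anthropic.com"
      ;;
    aws)
      echo "https://aws-external-anthropic.$AWS_REGION.api.aws"
      ;;
    gcp)
      # The project and Workspace are part of the path on Google Cloud.
      printf 'https://claude.googleapis.com/v1/projects/%s/locations/global/workspaces/%s/invoke\n' \
          "$ANTHROPIC_GOOGLE_CLOUD_PROJECT" "$ANTHROPIC_GOOGLE_CLOUD_WORKSPACE_ID"
      ;;
    *)
      echo "unknown platform: $1" >&2
      return 1
      ;;
  esac
}

echo "$(base_url anthropic)/v1/agents/agent_011CZkYpogX7uDKUyvBTophP"
```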