---
title: Get Artifact Activity
url: https://platform.claude.com/docs/en/api/beta/organization/analytics/artifacts/list
---

# Get Artifact Activity

**GET** `/v1/organizations/analytics/artifacts`

Get artifact-creation activity for a given day, broken out by MIME type.

Returns the organization's full (`artifact_type`, `is_shared`) cube, where
each row is a bucket for one combination of those two fields. Use
`group_by[]` to break the cube out per product, per member, or per RBAC
group, and `filter[]` to scope it. Only grouped queries paginate; otherwise
`next_page` is null. Requires an API key with the `read:analytics` scope.

## Query parameters

- `date: string`

  The day to get artifact activity for, as a UTC date in YYYY-MM-DD format. Must be no earlier than 2026-01-01. Data is typically available with a 1-day lag and may be revised by a few percent over the following days. The lag varies by query; the error for a too-recent date names the latest available day.

  format: date

- `"filter[]": optional array of string`

  Filters as `dimension:value`, e.g. `filter[]=rbac_group_id:{id}`. Repeat the parameter to combine filters: values for the same dimension are combined with OR, and different dimensions are combined with AND. An unsupported dimension returns 400. At most 100 entries.

  Supported dimensions on this endpoint and their value forms:

  - `artifact_type`: a canonical artifact MIME type (e.g. `text/markdown`) or `other`.

  - `is_shared`: `true` or `false`.

  - `product`: `chat_cowork_unified`, `chat`, `claude_code`, or `cowork` (the surfaces that create artifacts). `chat_cowork_unified` is accepted only where Chat and Cowork unified is available.

  - `rbac_group_id`: the tagged id (`rbac_group_...`, as emitted in responses and by the spend-limits API) or a bare group UUID. Matches users who held the group at any point during each covered UTC day (time-of-usage attribution).

  - `user_id`: a tagged user id (`user_...`), as emitted in responses.

  maxItems: 100

- `"group_by[]": optional array of BetaAnalyticsArtifactGroupBy`

  Dimensions to break results out by: any combination of `product`, `user_id`, and `rbac_group_id`. The ungrouped artifact-type cube is finite and returned in full; grouped queries multiply the cube and paginate via `next_page`. `product` takes the values `chat_cowork_unified`, `chat`, `claude_code`, or `cowork` (the surfaces that create artifacts). `rbac_group_id` attributes a user to every group they held at any point during the requested UTC day, so grouped rows are not an exclusive partition and summing them across groups can count the same activity more than once. At most 100 entries.

  maxItems: 100

  - `"product"`

  - `"rbac_group_id"`

  - `"user_id"`

- `limit: optional number`

  Maximum rows to return (1-1000, default 100). The ungrouped artifact-type cube is finite and returned in full; `limit` is the page size only when `group_by[]` multiplies the cube.

  minimum: 1, maximum: 1000

- `page: optional string`

  Opaque cursor from a previous response's `next_page` field. Valid only with `group_by[]`, because the ungrouped cube is never paginated.
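
The parameters above can be combined as in this minimal sketch, which asks for shared Markdown or SVG artifacts broken out by product. The function names `yesterday_utc` and `shared_docs_by_product` are hypothetical, the headers mirror this page's example request, and defaulting to yesterday assumes the typical 1-day lag holds for the query.

```bash
# Hypothetical helper: print yesterday's UTC date as YYYY-MM-DD.
# Tries GNU date syntax first, then falls back to BSD/macOS syntax.
yesterday_utc() {
  date -u -d '1 day ago' +%F 2>/dev/null || date -u -v-1d +%F
}

# Hypothetical helper: shared Markdown or SVG artifacts, grouped by product.
# Usage: shared_docs_by_product [YYYY-MM-DD]
shared_docs_by_product() {
  # Assumption: yesterday's data is already available (typical 1-day lag).
  local day="${1:-$(yesterday_utc)}"

  # The two artifact_type filters are ORed; is_shared is ANDed with them.
  curl -sS -G https://api.anthropic.com/v1/organizations/analytics/artifacts \
    -H 'anthropic-version: 2026-10-21' \
    -H "Authorization: Bearer $ANTHROPIC_API_KEY" \
    --data-urlencode "date=$day" \
    --data-urlencode 'filter[]=artifact_type:text/markdown' \
    --data-urlencode 'filter[]=artifact_type:image/svg+xml' \
    --data-urlencode 'filter[]=is_shared:true' \
    --data-urlencode 'group_by[]=product'
}
```

Call it as `shared_docs_by_product 2026-09-01`. The sketch uses `--data-urlencode` rather than `-d` so that the `+` in `image/svg+xml` is sent as `%2B`; an unescaped `+` in a query string is commonly decoded as a space.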

## Headers

- `"anthropic-version": optional string`

  The version of the Claude API you want to use.

  Read more about [versioning and our version history](https://platform.claude.com/docs/en/api/versioning?sdk=http).

## Returns

- `data: array of BetaAnalyticsArtifactActivity`

  - `artifact_type: string`

    Canonical artifact MIME type (e.g. `text/markdown`, `application/vnd.ant.react`, `image/svg+xml`), or `other`. Claude Code and Cowork artifacts report as `text/html`.

  - `artifacts_created_count: number`

    Number of artifacts created in this bucket on the requested day.

  - `distinct_user_count: number`

    Number of distinct users who created artifacts in this bucket on the requested day.

  - `is_shared: boolean`

    Whether the artifacts in this bucket have ever been shared (a Claude Code / Cowork artifact is shared once anyone beyond its creator may open it: named members, the whole organization, or anyone with the link).

  - `published_artifacts_created_count: number`

    Number of artifacts counted in `artifacts_created_count` that have been published (for Claude Code / Cowork artifacts: open to anyone with the link). Never exceeds `artifacts_created_count`.

  - `product: optional string or null`

    Product that produced this row's activity: one of `chat`, `claude_code`, `cowork`, `office_agent`, or `chat_cowork_unified` (Chat and Cowork unified). These are the canonical Cost & Usage product names; an `office_agent` row's per-surface breakdown is in its `office_metrics`. Present only when the request grouped by `product`.

    The values that occur depend on the endpoint:

    - On `/plugins`, only `cowork`, `claude_code`, and `chat_cowork_unified` occur (the only surfaces with plugin attribution).

    - On `/artifacts`, only `chat`, `claude_code`, `cowork`, and `chat_cowork_unified` occur (the surfaces that create artifacts).

    - `/apps/chat/projects` does not support the product dimension (a `product` entry in `group_by[]` or `filter[]` there is rejected).

  - `rbac_group_id: optional string or null`

    Tagged RBAC group identifier (`rbac_group_...`), matching the spend-limits API spelling. Present only when the request grouped by `rbac_group_id`.

  - `rbac_group_name: optional string or null`

    Resolved RBAC group display name, alongside `rbac_group_id` when name resolution is available. Null if the group has been deleted or its name could not be resolved; `rbac_group_id` remains the stable key.

  - `user_id: optional string or null`

    Tagged user identifier (e.g. `user_...`). Present only when the request grouped by `user_id`.

- `next_page: string or null`

  Cursor for the next page of a grouped query; always null for the ungrouped artifact-type cube, which is returned in full.
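
One way to walk a grouped query is to pass each `next_page` value back as `page` until it comes back null. This sketch assumes `jq` is installed and that follow-up requests should repeat the original `date`, `group_by[]`, and `limit` values; `fetch_rows_by_user` is a hypothetical name.

```bash
# Hypothetical helper: print every row of a per-user query, one JSON object per line.
# Usage: fetch_rows_by_user YYYY-MM-DD
fetch_rows_by_user() {
  local day="$1" cursor="" body

  while :; do
    # Reuse the positional parameters to hold the optional page argument.
    if [ -n "$cursor" ]; then
      set -- --data-urlencode "page=$cursor"
    else
      set --
    fi

    # Assumption: each page request repeats the same date, group_by[], and limit.
    # --fail makes curl exit non-zero on HTTP 400 and above, which stops the loop.
    body=$(curl -sS --fail -G https://api.anthropic.com/v1/organizations/analytics/artifacts \
      -H 'anthropic-version: 2026-10-21' \
      -H "Authorization: Bearer $ANTHROPIC_API_KEY" \
      --data-urlencode "date=$day" \
      --data-urlencode 'group_by[]=user_id' \
      --data-urlencode 'limit=1000' \
      "$@") || return 1

    printf '%s\n' "$body" | jq -c '.data[]'

    # A null next_page becomes an empty string, which marks the last page.
    cursor=$(printf '%s\n' "$body" | jq -r '.next_page // empty')
    [ -n "$cursor" ] || break
  done
}
```

For example, `fetch_rows_by_user 2026-09-01 > rows.jsonl` collects the whole day into a file. The cursor is treated as opaque and only URL-encoded, never parsed, and `limit=1000` (the maximum) keeps the number of requests low.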

## Example

```bash
curl -G https://api.anthropic.com/v1/organizations/analytics/artifacts \
    -H 'anthropic-version: 2026-10-21' \
    -H "Authorization: Bearer $ANTHROPIC_API_KEY" \
    -d 'date=2026-09-01'
```

### Response (200)

```json
{
  "data": [
    {
      "artifact_type": "artifact_type",
      "artifacts_created_count": 0,
      "distinct_user_count": 0,
      "is_shared": true,
      "published_artifacts_created_count": 0,
      "product": "product",
      "rbac_group_id": "rbac_group_id",
      "rbac_group_name": "rbac_group_name",
      "user_id": "user_id"
    }
  ],
  "next_page": "next_page"
}
```
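
A response of this shape can be rolled up to per-type totals by collapsing the `is_shared` axis. A minimal sketch, assuming `jq` is installed and the input is an ungrouped response; `totals_by_type` is a hypothetical name.

```bash
# Hypothetical helper: read a response on stdin and print one tab-separated
# line per artifact type: type, artifacts created, artifacts published.
# Assumption: the input is an ungrouped response, so its buckets do not overlap.
totals_by_type() {
  jq -r '
    .data
    | group_by(.artifact_type)      # collect the shared and unshared rows of each type
    | .[]
    | [ .[0].artifact_type,
        (map(.artifacts_created_count) | add),
        (map(.published_artifacts_created_count) | add) ]
    | @tsv
  '
}
```

Pipe the output of the example `curl` request into `totals_by_type`. The sketch leaves out `distinct_user_count` on purpose: a user who created both shared and unshared artifacts appears in both buckets, so adding those counts would overstate the number of users. Rows grouped by `rbac_group_id` overlap in a similar way and should not be summed across groups.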