---
title: Get Bundle
url: https://platform.claude.com/docs/en/api/beta/organization/claude_tag/bundles/retrieve
---

# Get Bundle

**GET** `/v1/organizations/claude_tag/bundles/{bundle_id}`

Get one Bundle. The response does not include what the Bundle grants. To read those grants, use Get Bundle Plugins for its Plugins, Get Bundle Repositories for its repositories, List Bundle Credentials for its credentials (without any secret), and List Bundle Domains for its domains.

## Path parameters

- `bundle_id: string`

  The Bundle's identifier, starting with `capp_`.
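
Because every Bundle identifier starts with `capp_`, a script can reject a malformed ID before sending a request. The following is a minimal sketch: `bundle_url` is a hypothetical helper, `capp_example` is a made-up ID, and only the prefix is checked because the rest of the ID format is not specified here.

```bash
# Hypothetical helper: print the request URL for a Bundle ID,
# or fail when the ID does not start with the documented capp_ prefix.
bundle_url() {
  case "$1" in
    capp_*)
      echo "https://api.anthropic.com/v1/organizations/claude_tag/bundles/$1"
      ;;
    *)
      echo "not a Bundle ID: $1" >&2
      return 1
      ;;
  esac
}

# capp_example is a made-up ID used only for illustration.
bundle_url "capp_example"
# prints: https://api.anthropic.com/v1/organizations/claude_tag/bundles/capp_example
```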

## Headers

- `"anthropic-version": optional string`

  The version of the Claude API you want to use.

  Read more about [versioning and our version history](https://platform.claude.com/docs/en/api/versioning?sdk=http).

- `"anthropic-beta": optional array of AnthropicBeta`

  The header is typed as optional, but this endpoint is in beta: requests must include `experimental-claude-tag-2026-10-21` in it.

  - `string`

  - `"computer-use-2024-10-22"`

  - `"computer-use-2025-01-24"`

  - `"output-128k-2025-02-19"`

  - `"mcp-client-2025-04-04"`

  - `"mcp-client-2025-11-20"`

  - `"dev-full-thinking-2025-05-14"`

  - `"interleaved-thinking-2025-05-14"`

  - `"code-execution-2025-05-22"`

  - `"context-1m-2025-08-07"`

  - `"context-management-2025-06-27"`

  - `"model-context-window-exceeded-2025-08-26"`

  - `"fast-mode-2026-02-01"`

  - `"output-300k-2026-03-24"`

  - `"user-profiles-2026-03-24"`

  - `"user-profiles-2026-08-18"`

  - `"user-profiles-2026-09-04"`

  - `"advisor-tool-2026-03-01"`

  - `"managed-agents-2026-04-01"`

  - `"dreaming-2026-04-21"`

  - `"thinking-token-count-2026-05-13"`

  - `"server-side-fallback-2026-06-01"`

  - `"server-side-fallback-2026-07-01"`

  - `"fallback-credit-2026-06-01"`

  - `"fallback-credit-2026-07-01"`

  - `"agent-memory-2026-07-22"`

  - `"mid-conversation-tool-changes-2026-07-01"`

  - `"compact-2026-01-12"`

  - `"computer-use-2025-11-24"`

  - `"mcp-tunnels-2026-06-22"`

  - `"structured-outputs-2025-11-13"`

  - `"task-budgets-2026-03-13"`

  - `"thinking-display-updates-2026-08-18"`

  - `"mid-conversation-output-config-2026-07-01"`

  - `"thinking-binding-controls-2026-08-01"`

  - `"mid-conversation-system-clear-at-2026-08-21"`

  - `"compact-2026-09-04"`

  - `"inline-tools-2026-09-15"`

  - `"mcp-client-2026-09-15"`

  - `"ce-plugins-2026-09-01"`

  - `"spend-limit-reads-2026-09-26"`

  - `"telemetry-destinations-2026-08-11"`

  - `"webhooks-2026-10-07"`

  - `"admin-user-sign-out-2026-10-08"`

  - `"message-threads-2026-08-12"`

  - `"analytics-usage-cost-2026-08-24"`

  - `"experimental-claude-tag-2026-10-21"`

  - `"admin-ip-allowlist-2026-10-22"`

  - `"ce-claude-code-managed-settings-2026-10-06"`

  - `"ce-connectors-2026-09-16"`

  - `"ce-project-tags-2026-10-09"`

  - `"efs-2026-10-01"`

  - `"google-managed-data-controls-2026-09-01"`

  - `"mcp-client-2026-11-21"`

  - `"platform-efs-attestation-2026-11-05"`

  - `"resumption-2026-10-08"`

  - `"thinking-display-titles-2026-12-01"`

  - `"user-profiles-billing-2026-10-01"`

## Returns

- `BetaClaudeTagBundle object`

  A named set of access that Claude can use in a Slack channel or a Slack workspace: connectors, Plugins, repositories, credentials, and domains. You can create and edit a Bundle in claude.ai or through this API. You can change its connectors or delete the Bundle only in claude.ai.

  - `type: "bundle"`

  - `id: string`

    The Bundle's identifier. Starts with `capp_`.

  - `created_at: string`

    Time the Bundle was created.

    format: date-time

  - `description: string or null`

    What the Bundle is for. Null when the Bundle has no description.

  - `display_name: string`

    The Bundle's name. Always set.

  - `instructions: string or null`

    Instructions for Claude, added to the instructions of every session that can use the Bundle. Null when the Bundle has no instructions.

  - `updated_at: string`

    Time of the last change to the Bundle.

    format: date-time
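
Of these fields, only `description` and `instructions` can be null, so a client should check them before use. A minimal sketch, assuming each key and its value appear on the same line of the response: `is_null` is a hypothetical helper, and the sample object is made up, with the timestamps left out.

```bash
# Hypothetical helper: succeed when the named field in the JSON on stdin is null.
# Assumption: the key and its value are on the same line.
is_null() {
  grep -Eq "\"$1\"[[:space:]]*:[[:space:]]*null"
}

# Made-up, abridged Bundle object used only for illustration.
bundle='{"type": "bundle", "id": "capp_example", "display_name": "Example", "description": null, "instructions": "Be brief."}'

# Report whether each nullable field has a value.
for field in description instructions; do
  if printf '%s\n' "$bundle" | is_null "$field"; then
    echo "$field: not set"
  else
    echo "$field: set"
  fi
done
# prints:
# description: not set
# instructions: set
```

Pattern matching keeps the sketch free of dependencies. A JSON parser is the sturdier choice when you also need to read the string values.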

## Errors

In addition to the errors listed here, any method can return the general [HTTP errors](https://platform.claude.com/docs/en/api/errors?sdk=http).

Each code below is the value of `error.details.error_code` in the response body.

- `api_key_scope_missing` (HTTP status 403)

  The API key lacks the scope the request needs: `read:claude_tag` for a read, `write:claude_tag` for a change.

- `claude_tag_writes_not_enabled` (HTTP status 403)

  Changes through the Claude Tag API are not enabled for the organization.

- `compliance_configuration_restricted` (HTTP status 403)

  The organization's compliance configuration does not let Claude Tag store anything new.

- `organization_level_scoped_api_key_required` (HTTP status 403)

  The credential is not a scoped API key that is bound at the organization level.
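
All four errors share HTTP status 403, so the status alone does not identify the cause; a client has to read `error.details.error_code`. The sketch below extracts the code and maps it to a short hint. Both functions are hypothetical helpers, the sample body is reduced to the documented path, and the extraction assumes the key and its value are on the same line.

```bash
# Hypothetical helper: print the error_code value from the JSON on stdin.
# Assumption: the key and its value are on the same line.
error_code() {
  sed -n 's/.*"error_code"[[:space:]]*:[[:space:]]*"\([^"]*\)".*/\1/p'
}

# Hypothetical helper: map a documented error code to a short hint.
explain_error() {
  case "$1" in
    api_key_scope_missing)
      echo "Use an API key with the read:claude_tag scope." ;;
    claude_tag_writes_not_enabled)
      echo "Changes through the Claude Tag API are not enabled." ;;
    compliance_configuration_restricted)
      echo "The compliance configuration blocks storing new data." ;;
    organization_level_scoped_api_key_required)
      echo "Use a scoped API key bound at the organization level." ;;
    *)
      # No known code: fall back to the general HTTP errors.
      echo "See the general HTTP errors." ;;
  esac
}

# Made-up, abridged error body containing only the documented path.
body='{"error": {"details": {"error_code": "api_key_scope_missing"}}}'

explain_error "$(printf '%s\n' "$body" | error_code)"
# prints: Use an API key with the read:claude_tag scope.
```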

## Example

```bash
# Set BUNDLE_ID (starts with capp_) and ANTHROPIC_API_KEY before running.
curl "https://api.anthropic.com/v1/organizations/claude_tag/bundles/$BUNDLE_ID" \
    -H 'anthropic-version: 2026-10-21' \
    -H 'anthropic-beta: experimental-claude-tag-2026-10-21' \
    -H "Authorization: Bearer $ANTHROPIC_API_KEY"
```
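
By default, curl exits successfully even when the server answers with an error status such as 403. A script that needs to tell success from failure can capture the status alongside the body. This is a minimal sketch that sends the same request; `get_bundle` is a hypothetical wrapper, and it assumes `ANTHROPIC_API_KEY` is set.

```bash
# Hypothetical wrapper: print the Bundle JSON on HTTP 200;
# otherwise print the status and body to stderr and fail.
get_bundle() {
  local response http_status body

  # -w appends the status code on its own line after the body.
  response=$(curl -sS -w '\n%{http_code}' \
    "https://api.anthropic.com/v1/organizations/claude_tag/bundles/$1" \
    -H 'anthropic-version: 2026-10-21' \
    -H 'anthropic-beta: experimental-claude-tag-2026-10-21' \
    -H "Authorization: Bearer $ANTHROPIC_API_KEY") || return 1

  # The last line is the status; everything before it is the body.
  http_status=$(printf '%s\n' "$response" | tail -n 1)
  body=$(printf '%s\n' "$response" | sed '$d')

  if [ "$http_status" = "200" ]; then
    printf '%s\n' "$body"
  else
    printf 'HTTP %s: %s\n' "$http_status" "$body" >&2
    return 1
  fi
}
```

Call it as `get_bundle "$BUNDLE_ID" > bundle.json`. Because error bodies go to stderr, they are not written to the output file.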

### Response (200)

```json
{
  "id": "id",
  "created_at": "2019-12-27T18:11:19.117Z",
  "description": "description",
  "display_name": "display_name",
  "instructions": "instructions",
  "type": "bundle",
  "updated_at": "2019-12-27T18:11:19.117Z"
}
```