---
title: Get Bundle Credential
url: https://platform.claude.com/docs/en/api/beta/organization/claude_tag/bundles/credentials/retrieve
---

# Get Bundle Credential

**GET** `/v1/organizations/claude_tag/bundles/{bundle_id}/credentials/{credential_id}`

Retrieve one credential that belongs to a Bundle. The response never includes the secret itself.

## Path parameters

- `bundle_id: string`

  The Bundle's identifier, starting with `capp_`.

- `credential_id: string`

  The credential's identifier, starting with `apc_`.
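
Because each identifier has its own prefix, a script can catch swapped or malformed arguments before it sends a request. A minimal sketch, assuming the prefix is the only property worth checking locally; `credential_path` is a hypothetical helper, and the two IDs come from the example response on this page.

```bash
# credential_path is a hypothetical helper, not part of any SDK or CLI.
# It prints the request path, or fails if an ID has the wrong prefix.
credential_path() {
  bundle_id=$1
  credential_id=$2

  # Assumption: checking for the prefix plus at least one more character is enough.
  case $bundle_id in
    capp_?*) ;;
    *) echo "bundle_id must start with capp_" >&2; return 1 ;;
  esac
  case $credential_id in
    apc_?*) ;;
    *) echo "credential_id must start with apc_" >&2; return 1 ;;
  esac

  printf '/v1/organizations/claude_tag/bundles/%s/credentials/%s\n' \
    "$bundle_id" "$credential_id"
}

credential_path capp_011CZkZjLP1cWxj5EtMmdgbq apc_01SvpyRQK3nN6eH9uhRA7n1q
```

A passing check does not mean the IDs exist; only the API can confirm that.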

## Headers

- `"anthropic-version": optional string`

  The version of the Claude API you want to use.

  Read more about [versioning and our version history](https://platform.claude.com/docs/en/api/versioning?sdk=http).

- `"anthropic-beta": optional array of AnthropicBeta`

  The header is typed as optional, but this endpoint is in beta: requests must send `experimental-claude-tag-2026-10-21` in it.

  - `string`

  - `"computer-use-2024-10-22"`

  - `"computer-use-2025-01-24"`

  - `"output-128k-2025-02-19"`

  - `"mcp-client-2025-04-04"`

  - `"mcp-client-2025-11-20"`

  - `"dev-full-thinking-2025-05-14"`

  - `"interleaved-thinking-2025-05-14"`

  - `"code-execution-2025-05-22"`

  - `"context-1m-2025-08-07"`

  - `"context-management-2025-06-27"`

  - `"model-context-window-exceeded-2025-08-26"`

  - `"fast-mode-2026-02-01"`

  - `"output-300k-2026-03-24"`

  - `"user-profiles-2026-03-24"`

  - `"user-profiles-2026-08-18"`

  - `"user-profiles-2026-09-04"`

  - `"advisor-tool-2026-03-01"`

  - `"managed-agents-2026-04-01"`

  - `"dreaming-2026-04-21"`

  - `"thinking-token-count-2026-05-13"`

  - `"server-side-fallback-2026-06-01"`

  - `"server-side-fallback-2026-07-01"`

  - `"fallback-credit-2026-06-01"`

  - `"fallback-credit-2026-07-01"`

  - `"agent-memory-2026-07-22"`

  - `"mid-conversation-tool-changes-2026-07-01"`

  - `"compact-2026-01-12"`

  - `"computer-use-2025-11-24"`

  - `"mcp-tunnels-2026-06-22"`

  - `"structured-outputs-2025-11-13"`

  - `"task-budgets-2026-03-13"`

  - `"thinking-display-updates-2026-08-18"`

  - `"mid-conversation-output-config-2026-07-01"`

  - `"thinking-binding-controls-2026-08-01"`

  - `"mid-conversation-system-clear-at-2026-08-21"`

  - `"compact-2026-09-04"`

  - `"inline-tools-2026-09-15"`

  - `"mcp-client-2026-09-15"`

  - `"ce-plugins-2026-09-01"`

  - `"spend-limit-reads-2026-09-26"`

  - `"telemetry-destinations-2026-08-11"`

  - `"webhooks-2026-10-07"`

  - `"admin-user-sign-out-2026-10-08"`

  - `"message-threads-2026-08-12"`

  - `"analytics-usage-cost-2026-08-24"`

  - `"experimental-claude-tag-2026-10-21"`

  - `"admin-ip-allowlist-2026-10-22"`

  - `"ce-claude-code-managed-settings-2026-10-06"`

  - `"ce-connectors-2026-09-16"`

  - `"ce-project-tags-2026-10-09"`

  - `"efs-2026-10-01"`

  - `"google-managed-data-controls-2026-09-01"`

  - `"mcp-client-2026-11-21"`

  - `"platform-efs-attestation-2026-11-05"`

  - `"resumption-2026-10-08"`

  - `"thinking-display-titles-2026-12-01"`

  - `"user-profiles-billing-2026-10-01"`

## Returns

- `BetaClaudeTagBundleCredential object`

  A secret that a Bundle holds for an outside service. Claude Tag adds it to the requests a session sends to that service, but never gives it to the session.

  - `type: "bundle_credential"`

  - `id: string`

    The credential's identifier. Starts with `apc_`.

  - `allowed_hosts: array of string`

    The hosts the credential is sent to. Each entry is either a hostname or `*.` followed by a domain. The `*.` form covers the hosts under that domain but not the domain itself. Never empty.

  - `auth: BetaClaudeTagBundleCredentialAuth`

    How the credential authenticates.

    - `BetaClaudeTagBundleCredentialBearerAuth object`

      The credential sends fixed headers.

      - `type: "bearer"`

      - `headers: array of BetaClaudeTagBundleCredentialHeader`

        The headers it sends. Their values are never returned.

        - `name: string`

          The header's name.

    - `BetaClaudeTagBundleCredentialBasicAuth object`

      The credential sends a username and password using HTTP Basic authentication. Neither is returned.

      - `type: "basic"`

    - `BetaClaudeTagBundleCredentialAnthropicOIDCAuth object`

      A credential of the type `anthropic_oidc`, which is managed in claude.ai.

      - `type: "anthropic_oidc"`

    - `BetaClaudeTagBundleCredentialAWSSigV4Auth object`

      A credential of the type `aws_sigv4`, which is managed in claude.ai.

      - `type: "aws_sigv4"`

    - `BetaClaudeTagBundleCredentialBodyParamAuth object`

      A credential of the type `body_param`, which is managed in claude.ai.

      - `type: "body_param"`

    - `BetaClaudeTagBundleCredentialGCPServiceAccountKeyAuth object`

      The credential sends an access token that Claude Tag obtains with a Google Cloud service-account key.

      - `type: "gcp_service_account_key"`

      - `scope: string`

        The scope of the credential's access tokens.

      - `subject: string or null`

        The email address of the Google Workspace user the credential acts as. Null when it acts as the service account itself.

    - `BetaClaudeTagBundleCredentialMCPOAuthAuth object`

      A credential of the type `mcp_oauth`, which is managed in claude.ai.

      - `type: "mcp_oauth"`

    - `BetaClaudeTagBundleCredentialOAuth2AuthorizationCodeAuth object`

      A credential of the type `oauth2_authorization_code`, which is managed in claude.ai.

      - `type: "oauth2_authorization_code"`

    - `BetaClaudeTagBundleCredentialOAuth2ClientCredentialsAuth object`

      A credential of the type `oauth2_client_credentials`, which is managed in claude.ai.

      - `type: "oauth2_client_credentials"`

    - `BetaClaudeTagBundleCredentialOAuth2JWTBearerAuth object`

      The credential sends an access token that Claude Tag obtains with a signed JWT (RFC 7523).

      - `type: "oauth2_jwt_bearer"`

      - `audience: string`

        The JWT's `aud` claim.

      - `issuer: string`

        The JWT's `iss` claim.

      - `jwt_lifetime_seconds: number`

        How long each JWT is valid, in seconds.

        format: int32

      - `scope: string or null`

        The JWT's `scope` claim. Null when it has none.

      - `subject: string or null`

        The JWT's `sub` claim. Null when it has none.

      - `token_endpoint: string`

        The URL that exchanges the JWT for an access token.

    - `BetaClaudeTagBundleCredentialGCPIAPAuth object`

      A credential of the type `gcp_iap`, which is managed in claude.ai.

      - `type: "gcp_iap"`

  - `bundle_id: string`

    The Bundle's identifier. Starts with `capp_`.

  - `created_at: string`

    Time the credential was created.

    format: date-time

  - `display_name: string`

    The credential's name. Always set.

  - `last_used_at: string or null`

    Time the credential was last sent. Null when it has never been sent. The value can lag behind the most recent use.

    format: date-time

  - `path_prefixes: array of string or null`

    The prefixes of the paths the credential is sent to. Empty when every path is allowed. Null when `read_only` is true.

  - `read_only: boolean`

    True when this API cannot update or delete the credential. A read-only credential must be changed in claude.ai instead.

  - `updated_at: string`

    Time of the last change to the credential.

    format: date-time
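
Together, `allowed_hosts` and `path_prefixes` describe which requests the credential is sent with. The sketch below approximates those two rules locally and is not the matching logic Claude Tag uses. It assumes that a `*.` entry covers subdomains at any depth, that hostnames are already lowercase, and that a prefix is a plain string match; `host_allowed` and `path_allowed` are hypothetical helpers.

```bash
# host_allowed HOST ENTRY... (hypothetical helper)
# Succeeds if HOST matches one of the allowed_hosts entries.
host_allowed() {
  host=$1
  shift
  for entry in "$@"; do
    case $entry in
      '*.'*)
        suffix=${entry#\*}           # "*.example.com" becomes ".example.com"
        # Require at least one character before the suffix, so the bare
        # domain does not match. Assumption: any subdomain depth matches.
        case $host in
          ?*"$suffix") return 0 ;;
        esac
        ;;
      "$host") return 0 ;;           # exact hostname; assumes lowercase input
    esac
  done
  return 1
}

# path_allowed PATH PREFIX... (hypothetical helper)
# Succeeds if PATH starts with one of the path_prefixes entries.
path_allowed() {
  request_path=$1
  shift
  if [ $# -eq 0 ]; then
    return 0                         # an empty list allows every path
  fi
  for prefix in "$@"; do
    case $request_path in
      "$prefix"*) return 0 ;;        # assumption: plain string prefix match
    esac
  done
  return 1
}

host_allowed api.example.com '*.example.com' && echo "subdomain is covered"
host_allowed example.com '*.example.com' || echo "bare domain is not covered"
path_allowed /api/v1/invoices /api/v1/ && echo "path is covered"
```

A null `path_prefixes` is not the same as an empty list: it accompanies a read-only credential, so do not read it as "every path is allowed".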

## Errors

In addition to the codes below, any method can return the general [HTTP errors](https://platform.claude.com/docs/en/api/errors?sdk=http).

Each code below is the value of `error.details.error_code` in the response body.

- `api_key_scope_missing` (HTTP status 403)

  The API key lacks the scope the request needs: `read:claude_tag` for a read, `write:claude_tag` for a change.

- `claude_tag_writes_not_enabled` (HTTP status 403)

  Changes through the Claude Tag API are not enabled for the organization.

- `compliance_configuration_restricted` (HTTP status 403)

  The organization's compliance configuration does not let Claude Tag store anything new.

- `organization_level_scoped_api_key_required` (HTTP status 403)

  The request was not authenticated with a scoped API key bound at the organization level.
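
All four codes share HTTP status 403, so the status alone does not identify the cause; a client has to branch on `error.details.error_code`. A minimal sketch, assuming the code has already been extracted from the response body; `explain_error` is a hypothetical helper, and its messages are paraphrases of the descriptions above rather than text the API returns.

```bash
# explain_error is a hypothetical helper. It maps an error_code value to a
# short hint and fails for any code not listed on this page.
explain_error() {
  case $1 in
    api_key_scope_missing)
      echo "The key needs read:claude_tag to read or write:claude_tag to change." ;;
    claude_tag_writes_not_enabled)
      echo "Changes through this API are not enabled for the organization." ;;
    compliance_configuration_restricted)
      echo "Compliance configuration blocks storing anything new." ;;
    organization_level_scoped_api_key_required)
      echo "Use a scoped API key bound at the organization level." ;;
    *)
      echo "Unlisted error code: $1" >&2
      return 1 ;;
  esac
}

explain_error api_key_scope_missing
```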

## Example

```bash
# Requires BUNDLE_ID, CREDENTIAL_ID, and ANTHROPIC_API_KEY in the environment.
curl "https://api.anthropic.com/v1/organizations/claude_tag/bundles/$BUNDLE_ID/credentials/$CREDENTIAL_ID" \
    -H 'anthropic-version: 2026-10-21' \
    -H 'anthropic-beta: experimental-claude-tag-2026-10-21' \
    -H "Authorization: Bearer $ANTHROPIC_API_KEY"
```
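
By default, curl exits with status 0 even when the server answers with an HTTP error, so a script needs to check the status code itself. A minimal sketch that wraps the same request, assuming 200 is the only success status; `get_credential` is a hypothetical helper.

```bash
# get_credential BUNDLE_ID CREDENTIAL_ID (hypothetical helper)
# Prints the body on success; prints the status and body to stderr otherwise.
get_credential() {
  # -w appends a newline and the HTTP status code after the body.
  response=$(curl -sS -w '\n%{http_code}' \
    "https://api.anthropic.com/v1/organizations/claude_tag/bundles/$1/credentials/$2" \
    -H 'anthropic-version: 2026-10-21' \
    -H 'anthropic-beta: experimental-claude-tag-2026-10-21' \
    -H "Authorization: Bearer $ANTHROPIC_API_KEY") || return 1

  http_status=$(printf '%s\n' "$response" | tail -n 1)  # last line
  body=$(printf '%s\n' "$response" | sed '$d')          # everything before it

  # Assumption: any status other than 200 is a failure.
  if [ "$http_status" = "200" ]; then
    printf '%s\n' "$body"
  else
    printf 'HTTP %s: %s\n' "$http_status" "$body" >&2
    return 1
  fi
}
```

Call it as `get_credential "$BUNDLE_ID" "$CREDENTIAL_ID"`. Keeping the body on failure preserves `error.details.error_code` for diagnosis.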

### Response (200)

```json
{
  "id": "apc_01SvpyRQK3nN6eH9uhRA7n1q",
  "allowed_hosts": [
    "api.example.com"
  ],
  "auth": {
    "headers": [
      {
        "name": "Authorization"
      }
    ],
    "type": "bearer"
  },
  "bundle_id": "capp_011CZkZjLP1cWxj5EtMmdgbq",
  "created_at": "2026-12-09T18:00:00Z",
  "display_name": "Internal billing API",
  "last_used_at": null,
  "path_prefixes": [
    "/api/v1/"
  ],
  "read_only": false,
  "type": "bundle_credential",
  "updated_at": "2026-12-09T18:00:00Z"
}
```
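
This response shows the `bearer` variant of `auth`. The object is a union keyed on `auth.type`, so the other fields depend on that value. A minimal sketch that restates the schema on this page as a lookup, assuming `auth.type` has already been extracted from the response; `auth_fields` is a hypothetical helper.

```bash
# auth_fields is a hypothetical helper. It prints the fields documented for
# an auth.type value, other than "type" itself.
auth_fields() {
  case $1 in
    bearer)
      echo "headers" ;;
    gcp_service_account_key)
      echo "scope subject" ;;
    oauth2_jwt_bearer)
      echo "audience issuer jwt_lifetime_seconds scope subject token_endpoint" ;;
    basic|anthropic_oidc|aws_sigv4|body_param|mcp_oauth|gcp_iap)
      echo "" ;;                     # only "type" is documented
    oauth2_authorization_code|oauth2_client_credentials)
      echo "" ;;                     # only "type" is documented
    *)
      # Assumption: an unlisted type should be reported, not ignored.
      echo "Unlisted auth type: $1" >&2
      return 1 ;;
  esac
}

auth_fields bearer
```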