---
title: Get Bundle Domain
url: https://platform.claude.com/docs/en/api/beta/organization/claude_tag/bundles/domains/retrieve
---

# Get Bundle Domain

**GET** `/v1/organizations/claude_tag/bundles/{bundle_id}/domains/{domain_id}`

Retrieve a single Bundle Domain by its identifier.

## Path parameters

- `bundle_id: string`

  The Bundle's identifier, starting with `capp_`.

- `domain_id: string`

  The Bundle Domain's identifier, starting with `apr_`.
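
Because each identifier has a fixed prefix, a client can catch swapped or malformed values before sending a request. This is a minimal sketch: `bundle_domain_url` is a hypothetical helper, and it checks only the prefixes documented above, not whether the identifiers exist.

```bash
# Hypothetical helper: print the request URL for a Bundle Domain.
# Usage: bundle_domain_url BUNDLE_ID DOMAIN_ID
# Fails when an identifier lacks its documented prefix.
bundle_domain_url() {
  case "$1" in
    capp_?*) ;;
    *) echo "bundle_id must start with capp_" >&2; return 1 ;;
  esac
  case "$2" in
    apr_?*) ;;
    *) echo "domain_id must start with apr_" >&2; return 1 ;;
  esac
  printf 'https://api.anthropic.com/v1/organizations/claude_tag/bundles/%s/domains/%s\n' "$1" "$2"
}

# Identifiers taken from the sample response on this page.
bundle_domain_url capp_011CZkZjLP1cWxj5EtMmdgbq apr_01SvpyRQK3nN6eH9uhRA7n1q
```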

## Headers

- `"anthropic-version": optional string`

  The version of the Claude API you want to use.

  Read more about [versioning and our version history](https://platform.claude.com/docs/en/api/versioning?sdk=http).

- `"anthropic-beta": optional array of AnthropicBeta`

  This endpoint is in beta: requests must include `experimental-claude-tag-2026-10-21` in this header, even though the header's type is marked optional.

  - `string`

  - `"computer-use-2024-10-22"`

  - `"computer-use-2025-01-24"`

  - `"output-128k-2025-02-19"`

  - `"mcp-client-2025-04-04"`

  - `"mcp-client-2025-11-20"`

  - `"dev-full-thinking-2025-05-14"`

  - `"interleaved-thinking-2025-05-14"`

  - `"code-execution-2025-05-22"`

  - `"context-1m-2025-08-07"`

  - `"context-management-2025-06-27"`

  - `"model-context-window-exceeded-2025-08-26"`

  - `"fast-mode-2026-02-01"`

  - `"output-300k-2026-03-24"`

  - `"user-profiles-2026-03-24"`

  - `"user-profiles-2026-08-18"`

  - `"user-profiles-2026-09-04"`

  - `"advisor-tool-2026-03-01"`

  - `"managed-agents-2026-04-01"`

  - `"dreaming-2026-04-21"`

  - `"thinking-token-count-2026-05-13"`

  - `"server-side-fallback-2026-06-01"`

  - `"server-side-fallback-2026-07-01"`

  - `"fallback-credit-2026-06-01"`

  - `"fallback-credit-2026-07-01"`

  - `"agent-memory-2026-07-22"`

  - `"mid-conversation-tool-changes-2026-07-01"`

  - `"compact-2026-01-12"`

  - `"computer-use-2025-11-24"`

  - `"mcp-tunnels-2026-06-22"`

  - `"structured-outputs-2025-11-13"`

  - `"task-budgets-2026-03-13"`

  - `"thinking-display-updates-2026-08-18"`

  - `"mid-conversation-output-config-2026-07-01"`

  - `"thinking-binding-controls-2026-08-01"`

  - `"mid-conversation-system-clear-at-2026-08-21"`

  - `"compact-2026-09-04"`

  - `"inline-tools-2026-09-15"`

  - `"mcp-client-2026-09-15"`

  - `"ce-plugins-2026-09-01"`

  - `"spend-limit-reads-2026-09-26"`

  - `"telemetry-destinations-2026-08-11"`

  - `"webhooks-2026-10-07"`

  - `"admin-user-sign-out-2026-10-08"`

  - `"message-threads-2026-08-12"`

  - `"analytics-usage-cost-2026-08-24"`

  - `"experimental-claude-tag-2026-10-21"`

  - `"admin-ip-allowlist-2026-10-22"`

  - `"ce-claude-code-managed-settings-2026-10-06"`

  - `"ce-connectors-2026-09-16"`

  - `"ce-project-tags-2026-10-09"`

  - `"efs-2026-10-01"`

  - `"google-managed-data-controls-2026-09-01"`

  - `"mcp-client-2026-11-21"`

  - `"platform-efs-attestation-2026-11-05"`

  - `"resumption-2026-10-08"`

  - `"thinking-display-titles-2026-12-01"`

  - `"user-profiles-billing-2026-10-01"`
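
One way to guarantee that the required beta is always sent is to build the header from it and append any others. This is a minimal sketch, assuming multiple betas are joined with commas in one header value; `beta_header` is a hypothetical helper.

```bash
# Hypothetical helper: print an anthropic-beta header line that always
# contains the beta this endpoint requires, plus any extra betas passed in.
# Assumption: multiple betas are sent as one comma-separated value.
beta_header() {
  value="experimental-claude-tag-2026-10-21"
  for beta in "$@"; do
    case ",$value," in
      *",$beta,"*) ;;              # already present, skip the duplicate
      *) value="$value,$beta" ;;
    esac
  done
  printf 'anthropic-beta: %s\n' "$value"
}

beta_header
# anthropic-beta: experimental-claude-tag-2026-10-21
```

The output can be passed straight to curl with `-H "$(beta_header)"`.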

## Returns

- `BetaClaudeTagBundleDomain object`

  A network rule of a Bundle. It allows or blocks requests in the sessions that can use the Bundle.

  - `type: "bundle_domain"`

  - `id: string`

    The Bundle Domain's identifier. Starts with `apr_`.

  - `action: BetaClaudeTagBundleDomainAction`

    What happens to the requests that `match` covers.

    - `BetaClaudeTagBundleDomainAllow object`

      Let the requests through.

      - `type: "allow"`

    - `BetaClaudeTagBundleDomainBlock object`

      Refuse the requests.

      - `type: "block"`

  - `bundle_id: string`

    The Bundle's identifier. Starts with `capp_`.

  - `created_at: string`

    Time the Bundle Domain was created.

    format: date-time

  - `match: BetaClaudeTagBundleDomainMatch`

    The requests the Bundle Domain covers.

    - `condition: string or null`

      A CEL expression that requests must also satisfy to be covered. Null when there is none. This API cannot set it.

    - `hosts: array of string`

      The hosts covered. Each entry is either a hostname or `*.` followed by a domain; the `*.` form covers the hosts under that domain but not the domain itself. `["*"]` covers every host. Never empty.

    - `methods: array of BetaClaudeTagBundleDomainMethod or null`

      The HTTP methods covered. Null covers every method.

      - `"GET"`

      - `"HEAD"`

      - `"POST"`

      - `"PUT"`

      - `"PATCH"`

      - `"DELETE"`

      - `"OPTIONS"`

    - `path_patterns: array of string or null`

      RE2 regular expressions for the paths covered. Null covers every path.

    - `ports: array of number or null`

      The ports covered. Null covers every port.

  - `read_only: boolean`

    True when this API cannot update or delete the Bundle Domain.

  - `updated_at: string`

    Time of the last change to the Bundle Domain.

    format: date-time
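
The three forms a `hosts` entry can take (exact hostname, `*.` wildcard, and `*`) can be sketched as below. `host_covered` is a hypothetical helper, not the service's matcher.

```bash
# Hypothetical helper: succeed when HOST is covered by one of the entries.
# Usage: host_covered HOST ENTRY...
host_covered() {
  host=$1
  shift
  for entry in "$@"; do
    case "$entry" in
      '*') return 0 ;;               # "*" covers every host
      '*.'*)
        suffix=${entry#?}            # "*.example.com" becomes ".example.com"
        case "$host" in
          ?*"$suffix") return 0 ;;   # needs text before the suffix, so the bare domain fails
        esac
        ;;
      "$host") return 0 ;;           # exact hostname
    esac
  done
  return 1
}

host_covered api.example.com '*.example.com' && echo covered || echo "not covered"  # covered
host_covered example.com '*.example.com' && echo covered || echo "not covered"      # not covered
```

To cover a domain and its subdomains together, a rule lists both entries, such as `example.com` and `*.example.com`.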

## Errors

Any method can also return the general [HTTP errors](https://platform.claude.com/docs/en/api/errors?sdk=http).

Each code below is the value of `error.details.error_code` in the response body.

- `api_key_scope_missing` (HTTP status 403)

  The API key lacks the scope the request needs: `read:claude_tag` for a read, `write:claude_tag` for a change.

- `claude_tag_writes_not_enabled` (HTTP status 403)

  Changes through the Claude Tag API are not enabled for the organization.

- `compliance_configuration_restricted` (HTTP status 403)

  The organization's compliance configuration does not let Claude Tag store anything new.

- `organization_level_scoped_api_key_required` (HTTP status 403)

  The credential is not a scoped API key that is bound at the organization level.
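
All four errors share HTTP status 403, so a client has to read `error.details.error_code` to tell them apart. This is a minimal sketch: `explain_error` is a hypothetical helper, the sample body is trimmed to the one documented field, and the `sed` extraction assumes the key and its value sit on the same line (a JSON parser is more robust).

```bash
# Hypothetical helper: read an error body on stdin and print a short hint.
# Assumption: "error_code" and its value are on the same line of the body.
explain_error() {
  code=$(sed -n 's/.*"error_code"[[:space:]]*:[[:space:]]*"\([^"]*\)".*/\1/p' | head -n 1)
  case "$code" in
    api_key_scope_missing)
      echo "API key lacks the required scope (read:claude_tag for a read)" ;;
    claude_tag_writes_not_enabled)
      echo "Claude Tag API changes are not enabled for the organization" ;;
    compliance_configuration_restricted)
      echo "Compliance configuration blocks Claude Tag from storing anything new" ;;
    organization_level_scoped_api_key_required)
      echo "Use a scoped API key bound at the organization level" ;;
    *)
      echo "No endpoint-specific code; see the general HTTP errors" ;;
  esac
}

# Illustrative body, trimmed to error.details.error_code.
echo '{"error":{"details":{"error_code":"api_key_scope_missing"}}}' | explain_error
# API key lacks the required scope (read:claude_tag for a read)
```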

## Example

```bash
# Set BUNDLE_ID (capp_...), DOMAIN_ID (apr_...), and ANTHROPIC_API_KEY first.
curl "https://api.anthropic.com/v1/organizations/claude_tag/bundles/$BUNDLE_ID/domains/$DOMAIN_ID" \
    -H 'anthropic-version: 2026-10-21' \
    -H 'anthropic-beta: experimental-claude-tag-2026-10-21' \
    -H "Authorization: Bearer $ANTHROPIC_API_KEY"
```

### Response (200)

```json
{
  "id": "apr_01SvpyRQK3nN6eH9uhRA7n1q",
  "action": {
    "type": "allow"
  },
  "bundle_id": "capp_011CZkZjLP1cWxj5EtMmdgbq",
  "created_at": "2026-12-01T17:00:00Z",
  "match": {
    "condition": null,
    "hosts": [
      "example.com"
    ],
    "methods": [
      "GET",
      "HEAD",
      "OPTIONS"
    ],
    "path_patterns": [
      "^/docs(/|$)"
    ],
    "ports": [
      443
    ]
  },
  "read_only": false,
  "type": "bundle_domain",
  "updated_at": "2026-12-01T17:00:00Z"
}
```
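
To show which requests the rule in this response covers, the sketch below hard-codes its `match` values. `sample_rule_covers` is a hypothetical helper. It assumes a request must fit every field of `match` at once and that the pattern is tested against the path alone. It also swaps in `grep -E` (POSIX extended regular expressions) for RE2, which treats this particular pattern the same way but differs for other syntax.

```bash
# Hypothetical helper: succeed when the sample rule covers a request.
# Usage: sample_rule_covers METHOD HOST PORT PATH
# Assumptions: all match fields must hold; grep -E stands in for RE2.
sample_rule_covers() {
  case "$1" in
    GET|HEAD|OPTIONS) ;;                        # methods
    *) return 1 ;;
  esac
  [ "$2" = "example.com" ] || return 1          # hosts
  [ "$3" = "443" ] || return 1                  # ports
  printf '%s\n' "$4" | grep -Eq '^/docs(/|$)'   # path_patterns
}

sample_rule_covers GET example.com 443 /docs/intro && echo covered || echo "not covered"   # covered
sample_rule_covers GET example.com 443 /docsearch && echo covered || echo "not covered"    # not covered
sample_rule_covers POST example.com 443 /docs && echo covered || echo "not covered"        # not covered
```

The `(/|$)` group in the pattern limits it to `/docs` itself and paths under `/docs/`, which is why `/docsearch` falls outside the rule.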