---
title: Get Bundle Plugins
url: https://platform.claude.com/docs/en/api/beta/organization/claude_tag/bundles/plugins/retrieve
---

# Get Bundle Plugins

**GET** `/v1/organizations/claude_tag/bundles/{bundle_id}/plugins`

Get the identifiers of the Plugins a Bundle holds.

## Path parameters

- `bundle_id: string`

  The Bundle's identifier, starting with `capp_`.
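
A minimal sketch of how `bundle_id` slots into the path, with a client-side check for the `capp_` prefix. The helper name `bundle_plugins_url` is hypothetical, and the check covers only the prefix, since the rest of the identifier's format is not specified here.

```bash
# bundle_plugins_url is a hypothetical helper, not part of the API.
# Prints the request URL for a Bundle ID, or fails if the capp_ prefix is missing.
bundle_plugins_url() {
  case "$1" in
    capp_?*)
      printf 'https://api.anthropic.com/v1/organizations/claude_tag/bundles/%s/plugins\n' "$1"
      ;;
    *)
      echo "not a Bundle ID: $1" >&2
      return 1
      ;;
  esac
}

bundle_plugins_url "capp_011CZkZjLP1cWxj5EtMmdgbq"
```

Checking the prefix locally can catch a common mix-up, such as passing a `plugin_` identifier, before any request is sent.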

## Headers

- `"anthropic-version": optional string`

  The version of the Claude API you want to use.

  For details, see [versioning and version history](https://platform.claude.com/docs/en/api/versioning?sdk=http).

- `"anthropic-beta": optional array of AnthropicBeta`

  This endpoint is in beta, so requests must include `experimental-claude-tag-2026-10-21` in this header even though the header is listed as optional.

  - `string`

  - `"computer-use-2024-10-22"`

  - `"computer-use-2025-01-24"`

  - `"output-128k-2025-02-19"`

  - `"mcp-client-2025-04-04"`

  - `"mcp-client-2025-11-20"`

  - `"dev-full-thinking-2025-05-14"`

  - `"interleaved-thinking-2025-05-14"`

  - `"code-execution-2025-05-22"`

  - `"context-1m-2025-08-07"`

  - `"context-management-2025-06-27"`

  - `"model-context-window-exceeded-2025-08-26"`

  - `"fast-mode-2026-02-01"`

  - `"output-300k-2026-03-24"`

  - `"user-profiles-2026-03-24"`

  - `"user-profiles-2026-08-18"`

  - `"user-profiles-2026-09-04"`

  - `"advisor-tool-2026-03-01"`

  - `"managed-agents-2026-04-01"`

  - `"dreaming-2026-04-21"`

  - `"thinking-token-count-2026-05-13"`

  - `"server-side-fallback-2026-06-01"`

  - `"server-side-fallback-2026-07-01"`

  - `"fallback-credit-2026-06-01"`

  - `"fallback-credit-2026-07-01"`

  - `"agent-memory-2026-07-22"`

  - `"mid-conversation-tool-changes-2026-07-01"`

  - `"compact-2026-01-12"`

  - `"computer-use-2025-11-24"`

  - `"mcp-tunnels-2026-06-22"`

  - `"structured-outputs-2025-11-13"`

  - `"task-budgets-2026-03-13"`

  - `"thinking-display-updates-2026-08-18"`

  - `"mid-conversation-output-config-2026-07-01"`

  - `"thinking-binding-controls-2026-08-01"`

  - `"mid-conversation-system-clear-at-2026-08-21"`

  - `"compact-2026-09-04"`

  - `"inline-tools-2026-09-15"`

  - `"mcp-client-2026-09-15"`

  - `"ce-plugins-2026-09-01"`

  - `"spend-limit-reads-2026-09-26"`

  - `"telemetry-destinations-2026-08-11"`

  - `"webhooks-2026-10-07"`

  - `"admin-user-sign-out-2026-10-08"`

  - `"message-threads-2026-08-12"`

  - `"analytics-usage-cost-2026-08-24"`

  - `"experimental-claude-tag-2026-10-21"`

  - `"admin-ip-allowlist-2026-10-22"`

  - `"ce-claude-code-managed-settings-2026-10-06"`

  - `"ce-connectors-2026-09-16"`

  - `"ce-project-tags-2026-10-09"`

  - `"efs-2026-10-01"`

  - `"google-managed-data-controls-2026-09-01"`

  - `"mcp-client-2026-11-21"`

  - `"platform-efs-attestation-2026-11-05"`

  - `"resumption-2026-10-08"`

  - `"thinking-display-titles-2026-12-01"`

  - `"user-profiles-billing-2026-10-01"`

## Returns

- `BetaClaudeTagBundlePlugins object`

  The Plugins a Bundle holds. They load in the sessions that can use the Bundle.

  - `type: "bundle_plugins"`

  - `bundle_id: string`

    The Bundle's identifier, starting with `capp_`.

  - `plugin_ids: array of string`

    The Plugins' identifiers, in the order the Bundle holds them. Each starts with `plugin_`, except entries added in claude.ai, which can have another form. The array is empty when the Bundle holds no Plugins.
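
A client reading `plugin_ids` probably should keep the order, accept entries without the `plugin_` prefix, and handle an empty array. A minimal sketch, assuming the identifiers arrive one per line on standard input; the helper name `label_plugin_ids`, the labels it prints, and the `example-other-form` value are hypothetical.

```bash
# label_plugin_ids is a hypothetical helper, not part of the API.
# Reads one identifier per line and prints: position, identifier, label.
label_plugin_ids() {
  local count=0
  local id
  while IFS= read -r id || [ -n "$id" ]; do
    [ -n "$id" ] || continue
    count=$((count + 1))
    case "$id" in
      plugin_*) printf '%d %s prefixed\n' "$count" "$id" ;;
      # Entries added in claude.ai can have another form, so keep them.
      *) printf '%d %s other\n' "$count" "$id" ;;
    esac
  done
  if [ "$count" -eq 0 ]; then
    echo "no plugins"
  fi
}

# example-other-form is a made-up placeholder for a non-prefixed entry.
printf '%s\n' "plugin_01JyHfbRkZvD1gW7oTqXc3Ne" "example-other-form" | label_plugin_ids
```

With `jq` installed and a response saved to a file (here a hypothetical `response.json`), the input can come from `jq -r '.plugin_ids[]' response.json | label_plugin_ids`.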

## Errors

Each code below is the value of `error.details.error_code` in the response body.

Like any method, this one can also return the general [HTTP errors](https://platform.claude.com/docs/en/api/errors?sdk=http).

- `api_key_scope_missing` (HTTP status 403)

  The API key lacks the scope the request needs: `read:claude_tag` for a read (such as this request), `write:claude_tag` for a change.

- `claude_tag_writes_not_enabled` (HTTP status 403)

  Changes through the Claude Tag API are not enabled for the organization.

- `compliance_configuration_restricted` (HTTP status 403)

  The organization's compliance configuration does not let Claude Tag store anything new.

- `organization_level_scoped_api_key_required` (HTTP status 403)

  The credential is not a scoped API key that is bound at the organization level.
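
All four codes share HTTP status 403, so the status alone does not identify the cause. One way to tell them apart is to branch on `error.details.error_code`, as in this sketch. The helper name `explain_error` is hypothetical, and the messages are paraphrases of the descriptions above, not text the API returns.

```bash
# explain_error is a hypothetical helper, not part of the API.
# Maps an error.details.error_code value to a short, locally written hint.
explain_error() {
  case "$1" in
    api_key_scope_missing)
      echo "the key needs read:claude_tag for a read or write:claude_tag for a change"
      ;;
    claude_tag_writes_not_enabled)
      echo "changes through the Claude Tag API are not enabled for the organization"
      ;;
    compliance_configuration_restricted)
      echo "the compliance configuration blocks Claude Tag from storing anything new"
      ;;
    organization_level_scoped_api_key_required)
      echo "use a scoped API key bound at the organization level"
      ;;
    *)
      # Unlisted or empty code: fall back to the general HTTP errors.
      echo "unlisted code, see the general HTTP errors"
      ;;
  esac
}

explain_error "api_key_scope_missing"
```

With `jq` installed and an error body saved to a hypothetical `error.json`, the code can be extracted with `jq -r '.error.details.error_code // empty' error.json`.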

## Example

```bash
curl "https://api.anthropic.com/v1/organizations/claude_tag/bundles/$BUNDLE_ID/plugins" \
    -H 'anthropic-version: 2026-10-21' \
    -H 'anthropic-beta: experimental-claude-tag-2026-10-21' \
    -H "Authorization: Bearer $ANTHROPIC_API_KEY"
```
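
By default, curl exits successfully even when the server answers with an HTTP error such as 403. For scripts, a minimal sketch that sends the same request and separates success from failure might look like this. The function name `get_bundle_plugins` is hypothetical, and it assumes `ANTHROPIC_API_KEY` is set and that only status 200 counts as success.

```bash
# get_bundle_plugins is a hypothetical wrapper, not part of the API.
# Prints the body on HTTP 200; otherwise writes status and body to stderr and fails.
get_bundle_plugins() {
  local body status rc
  body=$(mktemp) || return 1

  # -o saves the body to a file; -w prints the status code to stdout.
  if ! status=$(curl -sS -o "$body" -w '%{http_code}' \
      "https://api.anthropic.com/v1/organizations/claude_tag/bundles/$1/plugins" \
      -H 'anthropic-version: 2026-10-21' \
      -H 'anthropic-beta: experimental-claude-tag-2026-10-21' \
      -H "Authorization: Bearer $ANTHROPIC_API_KEY"); then
    rm -f "$body"
    return 1
  fi

  if [ "$status" = "200" ]; then
    cat "$body"
    rc=0
  else
    echo "HTTP $status" >&2
    cat "$body" >&2
    rc=1
  fi
  rm -f "$body"
  return "$rc"
}
```

Call it as `get_bundle_plugins "$BUNDLE_ID"`. Keeping the error body on standard error leaves `error.details.error_code` visible without mixing it into the output a caller parses.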

### Response (200)

```json
{
  "bundle_id": "capp_011CZkZjLP1cWxj5EtMmdgbq",
  "plugin_ids": [
    "plugin_01JyHfbRkZvD1gW7oTqXc3Ne"
  ],
  "type": "bundle_plugins"
}
```