---
title: Get Bundle Repositories
url: https://platform.claude.com/docs/en/api/beta/organization/claude_tag/bundles/repositories/retrieve
---

# Get Bundle Repositories

**GET** `/v1/organizations/claude_tag/bundles/{bundle_id}/repositories`

Get the GitHub repositories a Bundle grants Claude write access or read-only access to, listed by their current names. The response omits access to a personal account's repositories and any access that Claude's GitHub App cannot currently use.

## Path parameters

- `bundle_id: string`

  The Bundle's identifier, starting with `capp_`.
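
A client can check the `capp_` prefix before sending a request. This is a minimal sketch: `bundle_repositories_url` is a hypothetical helper name, and it assumes the rest of the identifier needs no URL encoding.

```bash
# Hypothetical helper: print the request URL for the Bundle ID in $1.
# Assumption: the ID contains only URL-safe characters.
bundle_repositories_url() {
  case "$1" in
    capp_?*)
      printf 'https://api.anthropic.com/v1/organizations/claude_tag/bundles/%s/repositories\n' "$1"
      ;;
    *)
      # Reject an empty value or one without the capp_ prefix.
      echo 'expected a Bundle ID starting with capp_' >&2
      return 1
      ;;
  esac
}

bundle_repositories_url capp_011CZkZjLP1cWxj5EtMmdgbq
```

The check catches mistakes such as an unset variable. It does not confirm that the Bundle exists.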

## Headers

- `"anthropic-version": optional string`

  The version of the Claude API you want to use.

  Read more about [versioning and our version history](https://platform.claude.com/docs/en/api/versioning?sdk=http).

- `"anthropic-beta": optional array of AnthropicBeta`

  This endpoint is in beta: although the header is listed as optional, requests must send `experimental-claude-tag-2026-10-21` in it.

  - `string`

  - `"computer-use-2024-10-22"`

  - `"computer-use-2025-01-24"`

  - `"output-128k-2025-02-19"`

  - `"mcp-client-2025-04-04"`

  - `"mcp-client-2025-11-20"`

  - `"dev-full-thinking-2025-05-14"`

  - `"interleaved-thinking-2025-05-14"`

  - `"code-execution-2025-05-22"`

  - `"context-1m-2025-08-07"`

  - `"context-management-2025-06-27"`

  - `"model-context-window-exceeded-2025-08-26"`

  - `"fast-mode-2026-02-01"`

  - `"output-300k-2026-03-24"`

  - `"user-profiles-2026-03-24"`

  - `"user-profiles-2026-08-18"`

  - `"user-profiles-2026-09-04"`

  - `"advisor-tool-2026-03-01"`

  - `"managed-agents-2026-04-01"`

  - `"dreaming-2026-04-21"`

  - `"thinking-token-count-2026-05-13"`

  - `"server-side-fallback-2026-06-01"`

  - `"server-side-fallback-2026-07-01"`

  - `"fallback-credit-2026-06-01"`

  - `"fallback-credit-2026-07-01"`

  - `"agent-memory-2026-07-22"`

  - `"mid-conversation-tool-changes-2026-07-01"`

  - `"compact-2026-01-12"`

  - `"computer-use-2025-11-24"`

  - `"mcp-tunnels-2026-06-22"`

  - `"structured-outputs-2025-11-13"`

  - `"task-budgets-2026-03-13"`

  - `"thinking-display-updates-2026-08-18"`

  - `"mid-conversation-output-config-2026-07-01"`

  - `"thinking-binding-controls-2026-08-01"`

  - `"mid-conversation-system-clear-at-2026-08-21"`

  - `"compact-2026-09-04"`

  - `"inline-tools-2026-09-15"`

  - `"mcp-client-2026-09-15"`

  - `"ce-plugins-2026-09-01"`

  - `"spend-limit-reads-2026-09-26"`

  - `"telemetry-destinations-2026-08-11"`

  - `"webhooks-2026-10-07"`

  - `"admin-user-sign-out-2026-10-08"`

  - `"message-threads-2026-08-12"`

  - `"analytics-usage-cost-2026-08-24"`

  - `"experimental-claude-tag-2026-10-21"`

  - `"admin-ip-allowlist-2026-10-22"`

  - `"ce-claude-code-managed-settings-2026-10-06"`

  - `"ce-connectors-2026-09-16"`

  - `"ce-project-tags-2026-10-09"`

  - `"efs-2026-10-01"`

  - `"google-managed-data-controls-2026-09-01"`

  - `"mcp-client-2026-11-21"`

  - `"platform-efs-attestation-2026-11-05"`

  - `"resumption-2026-10-08"`

  - `"thinking-display-titles-2026-12-01"`

  - `"user-profiles-billing-2026-10-01"`

## Returns

- `BetaClaudeTagBundleRepositories object`

  The GitHub repositories a Bundle grants Claude write access or read-only access to.

  - `type: "bundle_repositories"`

  - `bundle_id: string`

    The Bundle's identifier, starting with `capp_`.

  - `read_only_repositories: array of string`

    The repositories with read-only access, spelled and sorted like `repositories`. A repository with write access appears only in `repositories`.

  - `repositories: array of string`

    The repositories with write access. Each entry has the form `owner/repo`, or `owner/*` for every repository Claude's GitHub App reaches in that GitHub organization, prefixed with `host/` on a GitHub Enterprise host. Entries use GitHub's current spelling, and the list is sorted by code point after lowercasing.
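
To compare a local list against a response, it helps to sort it by the same rule. A minimal sketch of that ordering, assuming ASCII names (so byte order equals code point order); `sort_like_api` and the entry `Acme/Web` are hypothetical.

```bash
# Hypothetical helper: sort stdin lines by code point after lowercasing,
# keeping the original spelling. Assumption: names are ASCII.
sort_like_api() {
  # Prefix each line with a lowercase key, sort bytewise on it, then drop it.
  awk '{ printf "%s\t%s\n", tolower($0), $0 }' |
    LC_ALL=C sort -t "$(printf '\t')" -k1,1 |
    cut -f2-
}

printf '%s\n' 'acme/api' 'Acme/Web' 'acme-labs/*' | sort_like_api
# prints:
# acme-labs/*
# acme/api
# Acme/Web
```

`acme-labs/*` sorts first because `-` (U+002D) precedes `/` (U+002F). `LC_ALL=C` matters here, since locale-aware sorting can order punctuation differently.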

## Errors

Like any method, this one can also return the general [HTTP errors](https://platform.claude.com/docs/en/api/errors?sdk=http).

Each code below is the value of `error.details.error_code` in the response body.

- `api_key_scope_missing` (HTTP status 403)

  The API key lacks the scope the request needs: `read:claude_tag` for a read, `write:claude_tag` for a change.

- `claude_tag_writes_not_enabled` (HTTP status 403)

  Changes through the Claude Tag API are not enabled for the organization.

- `compliance_configuration_restricted` (HTTP status 403)

  The organization's compliance configuration does not let Claude Tag store anything new.

- `organization_level_scoped_api_key_required` (HTTP status 403)

  The credential is not a scoped API key that is bound at the organization level.
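
All four codes share HTTP status 403, so a client has to branch on `error.details.error_code` to tell them apart. One possible sketch follows; `explain_error_code` is a hypothetical helper name, and the hint messages are assumptions inferred from the descriptions above.

```bash
# Hypothetical helper: map an error_code value to a short hint.
# Assumption: the hints are illustrative, not messages the API returns.
explain_error_code() {
  case "$1" in
    api_key_scope_missing)
      # This endpoint is a read, so the relevant scope is read:claude_tag.
      echo 'use a key with the read:claude_tag scope'
      ;;
    organization_level_scoped_api_key_required)
      echo 'use a scoped API key bound at the organization level'
      ;;
    claude_tag_writes_not_enabled | compliance_configuration_restricted)
      # Both codes describe organization settings rather than the key.
      echo 'check the organization settings'
      ;;
    *)
      echo 'see the general HTTP errors'
      ;;
  esac
}

explain_error_code api_key_scope_missing
# prints: use a key with the read:claude_tag scope
```

If `jq` is available, `jq -r '.error.details.error_code'` extracts the code from a response body.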

## Example

```bash
# Set BUNDLE_ID and ANTHROPIC_API_KEY in the environment first.
curl "https://api.anthropic.com/v1/organizations/claude_tag/bundles/$BUNDLE_ID/repositories" \
    -H 'anthropic-version: 2026-10-21' \
    -H 'anthropic-beta: experimental-claude-tag-2026-10-21' \
    -H "Authorization: Bearer $ANTHROPIC_API_KEY"
```

### Response (200)

```json
{
  "bundle_id": "capp_011CZkZjLP1cWxj5EtMmdgbq",
  "read_only_repositories": [
    "acme/docs"
  ],
  "repositories": [
    "acme/api",
    "acme-labs/*"
  ],
  "type": "bundle_repositories"
}
```
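
The two lists in this response can be used to look up the access a Bundle grants for one repository, including `owner/*` entries. This is a minimal sketch: the helper names and the repositories `acme-labs/site` and `acme/other` are hypothetical, and the helpers lowercase names before comparing them. The two lists can't overlap, so at most one of them matches a repository.

```bash
# Hypothetical helper: lowercase $1.
lower() { printf '%s' "$1" | tr '[:upper:]' '[:lower:]'; }

# Hypothetical helper: succeed if repository $1 matches a line of list $2,
# either exactly or through its owner/* (or host/owner/*) entry.
covered_by() {
  repo=$(lower "$1")
  printf '%s\n' "$(lower "$2")" | grep -Fxq -e "$repo" -e "${repo%/*}/*"
}

# Hypothetical helper: $1 = repository, $2 = write list, $3 = read-only list.
# The lists can't overlap, so at most one of them matches.
access_level() {
  if covered_by "$1" "$2"; then
    echo write
  elif covered_by "$1" "$3"; then
    echo read-only
  else
    echo none
  fi
}

# The lists from the response, one entry per line.
write_list=$(printf '%s\n' 'acme-labs/*' 'acme/api')
read_list='acme/docs'

access_level acme-labs/site "$write_list" "$read_list" # prints: write
access_level acme/docs "$write_list" "$read_list"      # prints: read-only
access_level acme/other "$write_list" "$read_list"     # prints: none
```

A wildcard match is not proof of access, because `owner/*` covers only the repositories Claude's GitHub App reaches in that organization.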