---
title: Get Bundle Target
url: https://platform.claude.com/docs/en/api/beta/organization/claude_tag/bundles/targets/retrieve
---

# Get Bundle Target

**GET** `/v1/organizations/claude_tag/bundles/{bundle_id}/targets/{target_id}`

Get one Bundle Target. Returns 404 when `target_id` identifies a Bundle Target that belongs to a different Bundle, or when the Bundle Target has been detached.

## Path parameters

- `bundle_id: string`

  The Bundle's identifier, starting with `capp_`.

- `target_id: string`

  The Bundle Target's identifier, starting with `btgt_`, as returned by Attach Bundle and List Bundle Targets. It is never the identifier of the Slack channel or workspace.
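
Because both identifiers have a fixed prefix, a client can catch a wrong value before sending the request. A minimal sketch, assuming a hypothetical helper named `bundle_target_path` and placeholder identifiers (`capp_example`, `btgt_example`):

```bash
# Hypothetical helper: checks the documented prefixes, then prints the request path.
bundle_target_path() {
  local bundle_id="$1"
  local target_id="$2"

  case "$bundle_id" in
    capp_*) ;;
    *) echo "bundle_id must start with capp_" >&2; return 1 ;;
  esac

  case "$target_id" in
    btgt_*) ;;
    # A channel (slch_) or workspace (slws_) identifier is not a valid target_id.
    slch_* | slws_*) echo "target_id is a channel or workspace identifier" >&2; return 1 ;;
    *) echo "target_id must start with btgt_" >&2; return 1 ;;
  esac

  printf '/v1/organizations/claude_tag/bundles/%s/targets/%s\n' "$bundle_id" "$target_id"
}

# Placeholder identifiers, for illustration only.
bundle_target_path capp_example btgt_example
# prints /v1/organizations/claude_tag/bundles/capp_example/targets/btgt_example
```

The check covers only the prefix. The rest of the Bundle Target identifier is opaque, so the sketch does not parse it.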

## Headers

- `"anthropic-version": optional string`

  The version of the Claude API you want to use.

  Read more in the [versioning guide and version history](https://platform.claude.com/docs/en/api/versioning?sdk=http).

- `"anthropic-beta": optional array of AnthropicBeta`

  Although the header is typed as optional, this endpoint is in beta, so requests must send `experimental-claude-tag-2026-10-21` in it.

  - `string`

  - `"computer-use-2024-10-22"`

  - `"computer-use-2025-01-24"`

  - `"output-128k-2025-02-19"`

  - `"mcp-client-2025-04-04"`

  - `"mcp-client-2025-11-20"`

  - `"dev-full-thinking-2025-05-14"`

  - `"interleaved-thinking-2025-05-14"`

  - `"code-execution-2025-05-22"`

  - `"context-1m-2025-08-07"`

  - `"context-management-2025-06-27"`

  - `"model-context-window-exceeded-2025-08-26"`

  - `"fast-mode-2026-02-01"`

  - `"output-300k-2026-03-24"`

  - `"user-profiles-2026-03-24"`

  - `"user-profiles-2026-08-18"`

  - `"user-profiles-2026-09-04"`

  - `"advisor-tool-2026-03-01"`

  - `"managed-agents-2026-04-01"`

  - `"dreaming-2026-04-21"`

  - `"thinking-token-count-2026-05-13"`

  - `"server-side-fallback-2026-06-01"`

  - `"server-side-fallback-2026-07-01"`

  - `"fallback-credit-2026-06-01"`

  - `"fallback-credit-2026-07-01"`

  - `"agent-memory-2026-07-22"`

  - `"mid-conversation-tool-changes-2026-07-01"`

  - `"compact-2026-01-12"`

  - `"computer-use-2025-11-24"`

  - `"mcp-tunnels-2026-06-22"`

  - `"structured-outputs-2025-11-13"`

  - `"task-budgets-2026-03-13"`

  - `"thinking-display-updates-2026-08-18"`

  - `"mid-conversation-output-config-2026-07-01"`

  - `"thinking-binding-controls-2026-08-01"`

  - `"mid-conversation-system-clear-at-2026-08-21"`

  - `"compact-2026-09-04"`

  - `"inline-tools-2026-09-15"`

  - `"mcp-client-2026-09-15"`

  - `"ce-plugins-2026-09-01"`

  - `"spend-limit-reads-2026-09-26"`

  - `"telemetry-destinations-2026-08-11"`

  - `"webhooks-2026-10-07"`

  - `"admin-user-sign-out-2026-10-08"`

  - `"message-threads-2026-08-12"`

  - `"analytics-usage-cost-2026-08-24"`

  - `"experimental-claude-tag-2026-10-21"`

  - `"admin-ip-allowlist-2026-10-22"`

  - `"ce-claude-code-managed-settings-2026-10-06"`

  - `"ce-connectors-2026-09-16"`

  - `"ce-project-tags-2026-10-09"`

  - `"efs-2026-10-01"`

  - `"google-managed-data-controls-2026-09-01"`

  - `"mcp-client-2026-11-21"`

  - `"platform-efs-attestation-2026-11-05"`

  - `"resumption-2026-10-08"`

  - `"thinking-display-titles-2026-12-01"`

  - `"user-profiles-billing-2026-10-01"`
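
The header takes an array, and the Claude Tag beta has to be one of its values. A minimal sketch of building it, assuming a hypothetical helper named `beta_header` and assuming multiple values are sent as one comma-separated header value:

```bash
# Hypothetical helper: prints an anthropic-beta header that always includes
# the beta this endpoint requires, followed by any extra betas passed in.
beta_header() {
  local required='experimental-claude-tag-2026-10-21'
  local value="$required"
  local beta

  for beta in "$@"; do
    # Skip the required beta if the caller passed it again.
    if [ "$beta" != "$required" ]; then
      # Assumption: array values are joined with commas.
      value="$value,$beta"
    fi
  done

  printf 'anthropic-beta: %s\n' "$value"
}

beta_header
# prints anthropic-beta: experimental-claude-tag-2026-10-21
```

The result can be passed to curl as `-H "$(beta_header)"`.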

## Returns

- `BetaClaudeTagBundleTarget = BetaClaudeTagSlackChannelBundleTarget or BetaClaudeTagSlackWorkspaceBundleTarget`

  One Bundle attached to one Slack channel or one Slack workspace. More target types may be added.

  - `BetaClaudeTagSlackChannelBundleTarget object`

    One Bundle attached to one Slack channel. The Bundle can be used in that channel only.

    - `type: "slack_channel"`

    - `id: string`

      The Bundle Target's opaque identifier, starting with `btgt_`. It is unique to each Bundle Target, and the same Bundle and target always produce the same identifier, even after a detach and a new attach.

    - `created_at: string`

      Time the Bundle was attached.

      format: date-time

    - `slack_channel_id: string`

      The identifier of the Slack channel the Bundle is attached to, starting with `slch_`. It is the channel object's `id`, not Slack's `channel_id`.

  - `BetaClaudeTagSlackWorkspaceBundleTarget object`

    One Bundle attached to one Slack workspace. The Bundle can be used in the workspace and in every channel in it.

    - `type: "slack_workspace"`

    - `id: string`

      The Bundle Target's opaque identifier, starting with `btgt_`. It is unique to each Bundle Target, and the same Bundle and target always produce the same identifier, even after a detach and a new attach.

    - `created_at: string`

      Time the Bundle was attached.

      format: date-time

    - `slack_workspace_id: string`

      The identifier of the Slack workspace the Bundle is attached to, starting with `slws_`.
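
The `type` field tells the two variants apart and determines which identifier field is present. A minimal sketch of branching on it, assuming hypothetical helpers named `json_field` and `describe_target` and placeholder identifiers. The `sed` extraction is a stand-in for a real JSON parser and only suits simple string fields.

```bash
# Hypothetical helper: prints the string value of key $1 from JSON on stdin.
# Assumes the key and its value are on the same line, with no escaped quotes.
json_field() {
  sed -n 's/.*"'"$1"'"[[:space:]]*:[[:space:]]*"\([^"]*\)".*/\1/p' | head -n 1
}

# Hypothetical helper: prints where the Bundle is attached.
describe_target() {
  local body="$1"
  local target_type
  target_type="$(printf '%s\n' "$body" | json_field type)"

  case "$target_type" in
    slack_channel)
      printf 'channel %s\n' "$(printf '%s\n' "$body" | json_field slack_channel_id)" ;;
    slack_workspace)
      printf 'workspace %s\n' "$(printf '%s\n' "$body" | json_field slack_workspace_id)" ;;
    *)
      # New target types may appear, so report them instead of failing.
      printf 'unknown type %s\n' "$target_type" ;;
  esac
}

# Placeholder body, for illustration only.
describe_target '{"id": "btgt_example", "slack_channel_id": "slch_example", "type": "slack_channel"}'
# prints channel slch_example
```

The fallback branch keeps a client working when it meets a target type it does not know yet.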

## Errors

Any method can also return the general [HTTP errors](https://platform.claude.com/docs/en/api/errors?sdk=http).

Each code below is the value of `error.details.error_code` in the response body.

- `api_key_scope_missing` (HTTP status 403)

  The API key lacks the scope the request needs: `read:claude_tag` for a read, `write:claude_tag` for a change.

- `claude_tag_writes_not_enabled` (HTTP status 403)

  Changes through the Claude Tag API are not enabled for the organization.

- `compliance_configuration_restricted` (HTTP status 403)

  The organization's compliance configuration does not let Claude Tag store anything new.

- `organization_level_scoped_api_key_required` (HTTP status 403)

  The credential is not a scoped API key bound at the organization level.
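
All four codes share HTTP status 403, so the status alone does not identify the cause. A minimal sketch of reading the code instead, assuming a hypothetical helper named `explain_error`, a sample body reduced to the documented `error.details.error_code` path, and `sed` as a stand-in for a real JSON parser:

```bash
# Hypothetical helper: maps error.details.error_code to a short explanation.
explain_error() {
  local code
  # Assumes "error_code" appears once in the body, on one line with its value.
  code="$(printf '%s\n' "$1" \
    | sed -n 's/.*"error_code"[[:space:]]*:[[:space:]]*"\([^"]*\)".*/\1/p' \
    | head -n 1)"

  case "$code" in
    api_key_scope_missing)
      # This endpoint is a read, so the relevant scope is read:claude_tag.
      echo 'key lacks read:claude_tag' ;;
    claude_tag_writes_not_enabled)
      echo 'changes are not enabled for the organization' ;;
    compliance_configuration_restricted)
      echo 'compliance configuration blocks storing new data' ;;
    organization_level_scoped_api_key_required)
      echo 'use a scoped key bound at the organization level' ;;
    *)
      echo 'see the general HTTP errors' ;;
  esac
}

# Reduced sample body, for illustration only.
explain_error '{"error": {"details": {"error_code": "api_key_scope_missing"}}}'
# prints key lacks read:claude_tag
```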

## Example

```bash
# Requires BUNDLE_ID (capp_...), TARGET_ID (btgt_...), and ANTHROPIC_API_KEY to be set.
curl "https://api.anthropic.com/v1/organizations/claude_tag/bundles/$BUNDLE_ID/targets/$TARGET_ID" \
    -H 'anthropic-version: 2026-10-21' \
    -H 'anthropic-beta: experimental-claude-tag-2026-10-21' \
    -H "Authorization: Bearer $ANTHROPIC_API_KEY"
```

### Response (200)

```json
{
  "id": "id",
  "created_at": "2019-12-27T18:11:19.117Z",
  "slack_channel_id": "slack_channel_id",
  "type": "slack_channel"
}
```
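
A script often needs to tell a detached or mismatched target (404) apart from other failures. A minimal sketch that wraps the request above, assuming a hypothetical function named `get_bundle_target` and exit codes chosen for illustration:

```bash
# Hypothetical wrapper. Exit codes are an assumption of this sketch:
# 0 = found, 2 = 404, 1 = any other failure.
get_bundle_target() {
  local response http_status body

  # -w appends the HTTP status code on its own line after the body.
  response="$(curl -sS -w '\n%{http_code}' \
    "https://api.anthropic.com/v1/organizations/claude_tag/bundles/$1/targets/$2" \
    -H 'anthropic-version: 2026-10-21' \
    -H 'anthropic-beta: experimental-claude-tag-2026-10-21' \
    -H "Authorization: Bearer ${ANTHROPIC_API_KEY:-}")"

  http_status="$(printf '%s\n' "$response" | tail -n 1)"  # last line: status
  body="$(printf '%s\n' "$response" | sed '$d')"          # everything else: body

  case "$http_status" in
    200)
      printf '%s\n' "$body" ;;
    404)
      echo 'not found: target is detached or belongs to another Bundle' >&2
      return 2 ;;
    *)
      printf 'HTTP %s: %s\n' "$http_status" "$body" >&2
      return 1 ;;
  esac
}
```

Call it as `get_bundle_target "$BUNDLE_ID" "$TARGET_ID"`. Only a successful response goes to standard output, so the result can be piped to another tool without mixing in error text.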