---
title: Get Chat Project Usage
url: https://platform.claude.com/docs/en/api/beta/organization/analytics/apps/chat/projects/list
---

# Get Chat Project Usage

**GET** `/v1/organizations/analytics/apps/chat/projects`

Get per-project activity for a given day or date range, with cursor-based pagination.

Returns activity metrics for each project in the organization, sorted by
project ID. Use `group_by[]` to break projects out per member or per RBAC
group, and `filter[]` to scope results; the parameter descriptions list the
supported dimensions. Available to organizations on a Claude Enterprise
plan. Requires an API key with the `read:analytics` scope.
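
A minimal sketch of combining `group_by[]` and `filter[]` in one request. The host, `anthropic-version` value, and `Authorization` header come from this page's example request. The function name `projects_by_user` and its arguments are hypothetical.

```bash
# Hypothetical helper: one day of activity for two projects, one row per member.
# Usage: projects_by_user YYYY-MM-DD PROJECT_ID_A PROJECT_ID_B
projects_by_user() {
  # -G sends the --data-urlencode pairs as the query string of a GET request.
  # The two project_id filters share a dimension, so they are combined with OR.
  curl -sS -G https://api.anthropic.com/v1/organizations/analytics/apps/chat/projects \
    -H 'anthropic-version: 2026-10-21' \
    -H "Authorization: Bearer $ANTHROPIC_API_KEY" \
    --data-urlencode "date=$1" \
    --data-urlencode 'group_by[]=user_id' \
    --data-urlencode "filter[]=project_id:$2" \
    --data-urlencode "filter[]=project_id:$3"
}
```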

## Query parameters

- `date: optional string`

  UTC date in YYYY-MM-DD format. The day to get project activity for. Data is typically available with a 1-day lag (varies by query; the error for a too-recent date names the latest available day) and may be revised by a few percent over the following days. No earlier than 2026-01-01.

  format: date

- `ending_date: optional string`

  UTC date in YYYY-MM-DD format. End of the date range (exclusive); only valid with `starting_date`. Data is typically available with a 1-day lag (varies by query; the error for a too-recent date names the latest available day), so this can be at most today. When omitted, it defaults to today, resolved once when the first page is served and reused for the rest of the pagination sequence. At most 366 days after `starting_date`.

  format: date

- `"filter[]": optional array of string`

  Filters as `dimension:value`, e.g. `filter[]=rbac_group_id:{id}`. Repeat the parameter to combine filters: values within the same dimension are combined with OR, and different dimensions are combined with AND. Supported dimensions on this endpoint: `project_id`, `rbac_group_id`, `user_id`. Value forms: `project_id` takes a tagged project ID (`claude_proj_...`); `rbac_group_id` takes the tagged ID (`rbac_group_...`, as emitted in responses and by the spend-limits API) or a bare group UUID, and matches users who held the group at any point during each covered UTC day (time-of-usage attribution); `user_id` takes a tagged user ID (`user_...`), as emitted in responses. An unsupported dimension returns 400. At most 100 entries.

  maxItems: 100

- `"group_by[]": optional array of BetaAnalyticsProjectGroupBy`

  Dimensions to break results out by (e.g. `group_by[]=user_id`). Supported on this endpoint: `rbac_group_id`, `user_id`. Grouped rows carry the requested dimension values as additional fields and paginate like ungrouped responses via `next_page`; an unsupported dimension returns 400. `rbac_group_id` attributes a user to every group they held at any point during each covered UTC day, so grouped rows are not an exclusive partition and can sum above org-level totals. At most 100 entries.

  maxItems: 100

  - `"rbac_group_id"`

  - `"user_id"`

- `limit: optional number`

  Number of results per page (1-1000, default 100).

  minimum: 1, maximum: 1000

- `order: optional BetaAnalyticsOrder`

  Sort direction: `asc` or `desc`. Defaults to `asc` for the endpoint's sort column and to `desc` when `order_by` names a metric (a top-N ranking). Applies to `order_by`, or to the endpoint's default sort field when `order_by` is omitted.

  - `"asc"`

  - `"desc"`

- `order_by: optional string`

  Sort field. The only value supported on this endpoint is `project_id`, which is also the default; any other value returns 400. If the request also has `group_by[]` or a filter on `rbac_group_id` or `user_id`, sending `order_by` (or sending `order` without `order_by`) returns 400.

- `page: optional string`

  Opaque cursor from a previous response's `next_page` field.

- `starting_date: optional string`

  UTC date in YYYY-MM-DD format. Start of a date range (inclusive). Enables rollup mode, which returns one row per entity aggregated over the whole range. Addable counters are summed across days. A distinct count is never summed where summing could double-count. Each field's own description states how its range value is produced: recomputed exactly over the window, approximated (typical error under 2%), null, or, for creation-event counts whose per-day values cannot overlap, a per-day sum that is itself exact. Use either `date` or `starting_date`, not both. Data is typically available with a 1-day lag (varies by query; the error for a too-recent date names the latest available day) and may be revised by a few percent over the following days. No earlier than 2026-01-01.

  format: date
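
Several of these parameters constrain one another. The sketch below checks those combinations on the client before a request is sent. The function `check_params` is hypothetical, covers only the combination rules stated above (not date bounds or entry limits), and does not reproduce the server's validation.

```bash
# Hypothetical pre-flight check. Each argument is one name=value query pair.
# Returns 0 if no documented combination rule is broken, 1 otherwise.
check_params() {
  local has_date='' has_start='' has_end='' sorted='' scoped='' p
  for p in "$@"; do
    case $p in
      date=*)             has_date=1 ;;
      starting_date=*)    has_start=1 ;;
      ending_date=*)      has_end=1 ;;
      order=*|order_by=*) sorted=1 ;;
      # Quoting keeps the brackets literal in the pattern.
      'group_by[]='*|'filter[]=rbac_group_id:'*|'filter[]=user_id:'*) scoped=1 ;;
    esac
  done

  if [ -n "$has_date" ] && [ -n "$has_start" ]; then
    echo 'use either date or starting_date, not both' >&2
    return 1
  fi
  if [ -n "$has_end" ] && [ -z "$has_start" ]; then
    echo 'ending_date is only valid with starting_date' >&2
    return 1
  fi
  if [ -n "$sorted" ] && [ -n "$scoped" ]; then
    echo 'order/order_by conflicts with group_by[] or a group/user filter' >&2
    return 1
  fi
  return 0
}
```

A `project_id` filter does not conflict with sorting, so `check_params 'filter[]=project_id:claude_proj_x' order=desc` passes (`claude_proj_x` is a placeholder).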

## Headers

- `"anthropic-version": optional string`

  The version of the Claude API you want to use.

  Read more about [versioning and our version history](https://platform.claude.com/docs/en/api/versioning?sdk=http).

## Returns

- `data: array of BetaAnalyticsProjectActivity`

  - `created_at: string or null`

    Project creation timestamp in RFC 3339 format. Null if the project was deleted before attribution was recorded.

    format: date-time

  - `created_by: BetaAnalyticsUser or null`

    User who created the project. Null if the project was deleted before attribution was recorded, or if the creator's account no longer exists.

    - `type: "user"`

      Object type. Always `user`.

      default: user

    - `id: string`

      Tagged user identifier (e.g. `user_...`).

    - `email_address: string`

      Email address of the user.

  - `distinct_conversation_count: number or null`

    Number of distinct conversations in the project. Null on aggregated rows where a distinct count cannot be computed.

  - `distinct_user_count: number`

    Number of distinct users who used the project on the requested day or, in date-range mode, over the requested window. The date-range value is recomputed as an exact distinct count over the window, never a sum of per-day values.

  - `message_count: number`

    Number of messages sent in the project on the requested day or, in date-range mode, over the requested window.

  - `project_id: string`

    Tagged project identifier (e.g. `claude_proj_...`).

  - `project_name: string`

    Name of the project.

  - `rbac_group_id: optional string or null`

    Tagged RBAC group identifier (`rbac_group_...`), matching the spend-limits API spelling. Present only when the request grouped by `rbac_group_id`.

  - `rbac_group_name: optional string or null`

    Resolved RBAC group display name, alongside `rbac_group_id` when name resolution is available. Null if the group has been deleted or its name could not be resolved; `rbac_group_id` remains the stable key.

  - `user_id: optional string or null`

    Tagged user identifier (e.g. `user_...`). Present only when the request grouped by `user_id`.

- `next_page: string or null`

  Opaque cursor for the next page, or null if there are no more results.
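
To illustrate why `distinct_user_count` for a date range should not be rebuilt by adding up single-day responses, here is a small sketch on made-up data. The dates and user IDs are hypothetical, and the sketch shows the counting difference only, not how the service computes the field.

```bash
# Hypothetical activity for one project: one "day user" pair per line.
activity='2026-03-01 user_a
2026-03-01 user_b
2026-03-02 user_b
2026-03-02 user_c'

# Summing per-day distinct counts equals counting unique (day, user) pairs.
per_day_sum=$(printf '%s\n' "$activity" | sort -u | wc -l)

# A distinct count over the window drops the day and counts unique users.
window_distinct=$(printf '%s\n' "$activity" | cut -d' ' -f2 | sort -u | wc -l)

echo "sum of daily counts: $((per_day_sum))"      # 4 (user_b counted twice)
echo "distinct over window: $((window_distinct))" # 3
```

The same kind of overlap applies to rows grouped by `rbac_group_id`, where a user who held two groups is attributed to both.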

## Example

```bash
curl https://api.anthropic.com/v1/organizations/analytics/apps/chat/projects \
    -H 'anthropic-version: 2026-10-21' \
    -H "Authorization: Bearer $ANTHROPIC_API_KEY"
```
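
A date-range (rollup) request can be sketched the same way, reusing the host and headers from the request above. The function name `project_rollup` is hypothetical.

```bash
# Hypothetical helper: first page of a rollup over [START, END).
# Usage: project_rollup START [END]
project_rollup() {
  local start="$1" end="${2:-}"
  # Build the query pairs in the positional parameters.
  set -- --data-urlencode "starting_date=$start" --data-urlencode 'limit=1000'
  # Without ending_date, the API defaults the end of the range to today.
  if [ -n "$end" ]; then
    set -- "$@" --data-urlencode "ending_date=$end"
  fi
  curl -sS -G https://api.anthropic.com/v1/organizations/analytics/apps/chat/projects \
    -H 'anthropic-version: 2026-10-21' \
    -H "Authorization: Bearer $ANTHROPIC_API_KEY" \
    "$@"
}
```

Because `ending_date` is exclusive, `project_rollup 2026-03-01 2026-04-01` covers March 1 through March 31.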

### Response (200)

```json
{
  "data": [
    {
      "created_at": "2019-12-27T18:11:19.117Z",
      "created_by": {
        "id": "id",
        "email_address": "email_address",
        "type": "user"
      },
      "distinct_conversation_count": 0,
      "distinct_user_count": 0,
      "message_count": 0,
      "project_id": "project_id",
      "project_name": "project_name",
      "rbac_group_id": "rbac_group_id",
      "rbac_group_name": "rbac_group_name",
      "user_id": "user_id"
    }
  ],
  "next_page": "next_page"
}
```
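
A minimal sketch of following `next_page` until it is null. The function name `fetch_all_pages` is hypothetical. It assumes that the original query parameters are resent alongside `page` and that the cursor contains no escaped quote characters.

```bash
# Hypothetical helper: print every page of results for one day.
# Usage: fetch_all_pages YYYY-MM-DD
fetch_all_pages() {
  local day="$1" page='' body
  while :; do
    # Assumption: the original parameters are resent with each cursor.
    set -- --data-urlencode "date=$day"
    if [ -n "$page" ]; then
      set -- "$@" --data-urlencode "page=$page"
    fi
    # -f makes curl exit non-zero on HTTP errors such as 400.
    body=$(curl -fsS -G https://api.anthropic.com/v1/organizations/analytics/apps/chat/projects \
      -H 'anthropic-version: 2026-10-21' \
      -H "Authorization: Bearer $ANTHROPIC_API_KEY" \
      "$@") || return 1
    printf '%s\n' "$body"
    # Extract the cursor. A null next_page does not match and yields "".
    # Assumption: the cursor contains no escaped quotes.
    page=$(printf '%s\n' "$body" | sed -n 's/.*"next_page": *"\([^"]*\)".*/\1/p')
    [ -n "$page" ] || break
  done
}
```

The `sed` extraction avoids extra dependencies. A JSON parser such as `jq` is the more robust choice when it is available.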