---
title: Get Claude Code Managed Settings Configuration
url: https://platform.claude.com/docs/en/api/beta/organization/claude_code/managed_settings/configuration/retrieve
---

# Get Claude Code Managed Settings Configuration

**GET** `/v1/organizations/claude_code/managed_settings/configuration`

Retrieve the organization's Claude Code managed settings mode and RBAC Group order.

**Accepted credentials:** an organization-level Admin API key with the `read:claude_code_managed_settings` scope.

Every request must include the beta header `anthropic-beta: ce-claude-code-managed-settings-2026-10-06`. A request that omits the header, or that comes from an organization not enabled for this beta, returns `404`. The Claude Code Managed Settings API is in beta and is available only to Claude Enterprise organizations.
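
Because a `404` from this endpoint can signal a beta access problem rather than a wrong path, a client may want to report it separately. The following is a minimal sketch using only the Python standard library. The host, `anthropic-version` value, and `Authorization` scheme are copied from the curl example on this page; the function names, timeout, and error message are illustrative assumptions, not part of an official SDK.

```python
import json
import urllib.error
import urllib.request

URL = (
    "https://api.anthropic.com"
    "/v1/organizations/claude_code/managed_settings/configuration"
)
BETA = "ce-claude-code-managed-settings-2026-10-06"


def build_request(admin_api_key: str) -> urllib.request.Request:
    """Hypothetical helper: build the GET request with its headers."""
    return urllib.request.Request(
        URL,
        method="GET",
        headers={
            "anthropic-version": "2026-10-21",
            "anthropic-beta": BETA,  # omitting this header yields a 404
            "Authorization": f"Bearer {admin_api_key}",
        },
    )


def get_configuration(admin_api_key: str) -> dict:
    """Hypothetical helper: send the request and decode the JSON body."""
    request = build_request(admin_api_key)
    try:
        # The 30-second timeout is an arbitrary choice for this sketch.
        with urllib.request.urlopen(request, timeout=30) as response:
            return json.load(response)
    except urllib.error.HTTPError as err:
        if err.code == 404:
            # The beta header is always sent, so suspect beta access first.
            raise RuntimeError(
                "404: the organization may not be enabled for this beta"
            ) from err
        raise
```

Call `get_configuration` with an organization-level Admin API key that has the `read:claude_code_managed_settings` scope.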

## Headers

- `"anthropic-version": optional string`

  The version of the Claude API you want to use.

  Read more about [versioning and our version history](https://platform.claude.com/docs/en/api/versioning?sdk=http).

- `"anthropic-beta": array of AnthropicBeta`

  This endpoint is in beta: requests must send `ce-claude-code-managed-settings-2026-10-06` in this header.

  - `string`

  - `"computer-use-2024-10-22"`

  - `"computer-use-2025-01-24"`

  - `"output-128k-2025-02-19"`

  - `"mcp-client-2025-04-04"`

  - `"mcp-client-2025-11-20"`

  - `"dev-full-thinking-2025-05-14"`

  - `"interleaved-thinking-2025-05-14"`

  - `"code-execution-2025-05-22"`

  - `"context-1m-2025-08-07"`

  - `"context-management-2025-06-27"`

  - `"model-context-window-exceeded-2025-08-26"`

  - `"fast-mode-2026-02-01"`

  - `"output-300k-2026-03-24"`

  - `"user-profiles-2026-03-24"`

  - `"user-profiles-2026-08-18"`

  - `"user-profiles-2026-09-04"`

  - `"advisor-tool-2026-03-01"`

  - `"managed-agents-2026-04-01"`

  - `"dreaming-2026-04-21"`

  - `"thinking-token-count-2026-05-13"`

  - `"server-side-fallback-2026-06-01"`

  - `"server-side-fallback-2026-07-01"`

  - `"fallback-credit-2026-06-01"`

  - `"fallback-credit-2026-07-01"`

  - `"agent-memory-2026-07-22"`

  - `"mid-conversation-tool-changes-2026-07-01"`

  - `"compact-2026-01-12"`

  - `"computer-use-2025-11-24"`

  - `"mcp-tunnels-2026-06-22"`

  - `"structured-outputs-2025-11-13"`

  - `"task-budgets-2026-03-13"`

  - `"thinking-display-updates-2026-08-18"`

  - `"mid-conversation-output-config-2026-07-01"`

  - `"thinking-binding-controls-2026-08-01"`

  - `"mid-conversation-system-clear-at-2026-08-21"`

  - `"compact-2026-09-04"`

  - `"inline-tools-2026-09-15"`

  - `"mcp-client-2026-09-15"`

  - `"ce-plugins-2026-09-01"`

  - `"spend-limit-reads-2026-09-26"`

  - `"telemetry-destinations-2026-08-11"`

  - `"webhooks-2026-10-07"`

  - `"admin-user-sign-out-2026-10-08"`

  - `"message-threads-2026-08-12"`

  - `"analytics-usage-cost-2026-08-24"`

  - `"experimental-claude-tag-2026-10-21"`

  - `"admin-ip-allowlist-2026-10-22"`

  - `"ce-claude-code-managed-settings-2026-10-06"`

  - `"ce-connectors-2026-09-16"`

  - `"ce-project-tags-2026-10-09"`

  - `"efs-2026-10-01"`

  - `"google-managed-data-controls-2026-09-01"`

  - `"mcp-client-2026-11-21"`

  - `"platform-efs-attestation-2026-11-05"`

  - `"resumption-2026-10-08"`

  - `"thinking-display-titles-2026-12-01"`

  - `"user-profiles-billing-2026-10-01"`
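
Since `anthropic-beta` accepts an array, a client that enables other betas still has to include this endpoint's value. A minimal sketch, assuming the array is serialized as one comma-separated header value; the `beta_header` helper is hypothetical.

```python
REQUIRED_BETA = "ce-claude-code-managed-settings-2026-10-06"


def beta_header(*extra_betas: str) -> str:
    """Hypothetical helper: build an `anthropic-beta` value for this endpoint."""
    # dict.fromkeys drops duplicates while preserving insertion order.
    betas = dict.fromkeys([REQUIRED_BETA, *extra_betas])
    # Assumption: multiple betas are joined with commas in a single header.
    return ",".join(betas)


print(beta_header("ce-plugins-2026-09-01"))
# ce-claude-code-managed-settings-2026-10-06,ce-plugins-2026-09-01
```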

## Returns

- `BetaClaudeCodeManagedSettingsConfiguration object`

  - `type: "claude_code_managed_settings_configuration"`

    Always `claude_code_managed_settings_configuration`.

    default: claude_code_managed_settings_configuration

  - `mode: BetaClaudeCodeManagedSettingsMode`

    How the organization serves managed settings. In `organization` mode, every member receives the organization settings, which are set in claude.ai. In `rbac_groups` mode, each member receives the settings of the first RBAC Group in `rbac_group_order` that they belong to. A member who belongs to none of those groups receives the default settings, or no settings if no default is set.

    - `BetaClaudeCodeManagedSettingsOrganizationMode object`

      - `type: "organization"`

        Always `organization`.

        default: organization

    - `BetaClaudeCodeManagedSettingsRBACGroupsMode object`

      - `type: "rbac_groups"`

        Always `rbac_groups`.

        default: rbac_groups

  - `mode_updated_at: string or null`

    When the mode last changed, in RFC 3339 format, or `null` if it has never changed.

    format: date-time

  - `rbac_group_order: array of string`

    The IDs of all RBAC Groups that have settings, including deleted groups, ordered from highest to lowest precedence.

  - `rbac_group_order_version: string`

    An opaque version identifier for `rbac_group_order` that changes whenever the order does. Send it back when you submit a new order.
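
The precedence rules described for `mode` and `rbac_group_order` can be sketched as a first-match lookup. This is an illustration of the documented behavior, not the server's implementation. The function name, the returned labels, the group IDs, and the `member_group_ids` and `has_default` inputs are assumptions; this endpoint returns neither a member's groups nor whether a default is set.

```python
from typing import Iterable, Optional


def resolve_settings_source(
    config: dict, member_group_ids: Iterable[str], has_default: bool
) -> Optional[str]:
    """Hypothetical helper: name the source of a member's managed settings.

    Returns "organization", an RBAC Group ID, "default", or None (no settings).
    """
    mode = config["mode"]["type"]
    if mode == "organization":
        # Group membership is irrelevant in this mode.
        return "organization"
    if mode == "rbac_groups":
        memberships = set(member_group_ids)
        # The order is highest precedence first, so the first match wins.
        for group_id in config["rbac_group_order"]:
            if group_id in memberships:
                return group_id
        return "default" if has_default else None
    raise ValueError(f"unrecognized mode: {mode!r}")


# Hypothetical configuration and group IDs.
config = {
    "mode": {"type": "rbac_groups"},
    "rbac_group_order": ["rbac_group_a", "rbac_group_b"],
}
print(resolve_settings_source(config, ["rbac_group_b", "rbac_group_a"], True))
# rbac_group_a
print(resolve_settings_source(config, ["rbac_group_c"], False))
# None
```

The loop iterates over `rbac_group_order` rather than over the member's groups, so only the organization's order decides which group wins.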

## Example

```bash
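# ANTHROPIC_API_KEY must hold an organization-level Admin API key
# with the read:claude_code_managed_settings scope.
curl https://api.anthropic.com/v1/organizations/claude_code/managed_settings/configuration \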
    -H 'anthropic-version: 2026-10-21' \
    -H 'anthropic-beta: ce-claude-code-managed-settings-2026-10-06' \
    -H "Authorization: Bearer $ANTHROPIC_API_KEY"
```

### Response (200)

```json
{
  "mode": {
    "type": "organization"
  },
  "mode_updated_at": "2019-12-27T18:11:19.117Z",
  "rbac_group_order": [
    "rbac_group_012rppKaSVsmTo6NqRDXQXNF"
  ],
  "rbac_group_order_version": "rbac_group_order_version",
  "type": "claude_code_managed_settings_configuration"
}
```
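
One way to consume this response is to parse it into a typed object, handling the nullable `mode_updated_at` and treating `rbac_group_order_version` as opaque. A minimal sketch using the sample body above; the class and function names are hypothetical.

```python
import json
from dataclasses import dataclass
from datetime import datetime
from typing import Optional, Tuple


@dataclass(frozen=True)
class Configuration:
    """Hypothetical client-side model of the response."""

    mode: str
    mode_updated_at: Optional[datetime]
    rbac_group_order: Tuple[str, ...]
    rbac_group_order_version: str


def parse_configuration(body: str) -> Configuration:
    """Hypothetical helper: decode the JSON body into a Configuration."""
    data = json.loads(body)
    updated_at = data["mode_updated_at"]
    if updated_at is not None:
        # Python versions before 3.11 do not accept a "Z" suffix here.
        updated_at = datetime.fromisoformat(updated_at.replace("Z", "+00:00"))
    return Configuration(
        mode=data["mode"]["type"],
        mode_updated_at=updated_at,
        rbac_group_order=tuple(data["rbac_group_order"]),
        rbac_group_order_version=data["rbac_group_order_version"],
    )


def order_changed(previous: Configuration, current: Configuration) -> bool:
    """Hypothetical helper: compare the opaque versions for equality only."""
    return previous.rbac_group_order_version != current.rbac_group_order_version


SAMPLE = """{
  "mode": {"type": "organization"},
  "mode_updated_at": "2019-12-27T18:11:19.117Z",
  "rbac_group_order": ["rbac_group_012rppKaSVsmTo6NqRDXQXNF"],
  "rbac_group_order_version": "rbac_group_order_version",
  "type": "claude_code_managed_settings_configuration"
}"""

configuration = parse_configuration(SAMPLE)
print(configuration.mode)  # organization
```

Because the version is opaque, the sketch never parses or sorts it; it only checks whether two reads returned the same value.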