---
title: Get Claude Code Usage Report
url: https://platform.claude.com/docs/en/api/beta/organization/usage_report/retrieve_claude_code
---

# Get Claude Code Usage Report

**GET** `/v1/organizations/usage_report/claude_code`

Retrieve daily aggregated usage metrics for Claude Code users.
Organizations can use these metrics to analyze developer productivity and build custom dashboards.

## Query parameters

- `starting_at: string`

  UTC date in `YYYY-MM-DD` format. Returns metrics for this single day only.

  format: date, pattern: `^\d{4}-\d{2}-\d{2}$`

- `limit: optional number`

  Number of records per page (default: 20, max: 1000).

  default: 20, minimum: 1, maximum: 1000

- `page: optional string`

  Opaque cursor token from the previous response's `next_page` field.
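
Because `starting_at` covers a single day, a multi-day report needs one request per date. The following is a minimal sketch that checks a start date against the documented pattern and lists the dates to request. The `list_days` helper is hypothetical, and it assumes GNU `date` is available.

```bash
# Hypothetical helper: print COUNT consecutive UTC dates beginning at START.
# Assumption: GNU date, which accepts relative expressions through -d.
list_days() {
  local start="$1" count="$2" i=0

  # Reject input that does not match the documented starting_at pattern.
  if ! printf '%s\n' "$start" | grep -Eq '^[0-9]{4}-[0-9]{2}-[0-9]{2}$'; then
    echo "expected YYYY-MM-DD, got: $start" >&2
    return 1
  fi

  # Emit one date per line, each usable as a starting_at value.
  while [ "$i" -lt "$count" ]; do
    date -u -d "$start + $i days" +%F
    i=$((i + 1))
  done
}
```

For example, `list_days 2025-08-30 3` prints `2025-08-30`, `2025-08-31`, and `2025-09-01`, one per line.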

## Headers

- `"anthropic-version": optional string`

  The version of the Claude API you want to use.

  Read more in the [versioning and version history](https://platform.claude.com/docs/en/api/versioning?sdk=http) documentation.

## Returns

- `BetaClaudeCodeUsageReport object`

  - `data: array of object`

    List of Claude Code usage records for the requested date.

    - `actor: UserActor or APIActor`

      The user or API key that performed the Claude Code actions.

      - `UserActor object`

        - `type: "user_actor"`

          Actor type. Always `"user_actor"` for a user.

        - `email_address: string`

          Email address of the user who performed Claude Code actions.

      - `APIActor object`

        - `type: "api_actor"`

          Actor type. Always `"api_actor"` for an API key.

        - `api_key_name: string`

          Name of the API key used to perform Claude Code actions.

    - `core_metrics: object`

      Core productivity metrics measuring Claude Code usage and impact.

      - `commits_by_claude_code: number`

        Number of git commits created through Claude Code's commit functionality.

      - `lines_of_code: object`

        Statistics on code changes made through Claude Code.

        - `added: number`

          Total number of lines of code added across all files by Claude Code.

        - `removed: number`

          Total number of lines of code removed across all files by Claude Code.

      - `num_sessions: number`

        Number of distinct Claude Code sessions initiated by this actor.

      - `pull_requests_by_claude_code: number`

        Number of pull requests created through Claude Code's PR functionality.

    - `customer_type: "api" or "subscription"`

      Type of customer account (`"api"` for API customers, `"subscription"` for Pro/Team customers).

      - `"api"`

      - `"subscription"`

    - `date: string`

      UTC day the usage metrics cover, as an RFC 3339 timestamp at midnight UTC
      (for example `2025-08-08T00:00:00Z`).

      format: date-time

    - `is_remote: boolean`

      Whether the usage came from remote Claude Code sessions, such as Claude Code
      on the web. Remote and local usage are reported as separate rows.

    - `model_breakdown: array of object`

      Token usage and cost breakdown by AI model used.

      - `estimated_cost: object`

        Estimated cost of using this model.

        - `amount: number`

          Estimated cost amount in minor currency units (e.g., cents for USD).

        - `currency: string`

          Currency code for the estimated cost (e.g., `"USD"`).

      - `model: string`

        Name of the AI model used for Claude Code interactions.

      - `tokens: object`

        Token usage breakdown for this model.

        - `cache_creation: number`

          Number of cache creation tokens consumed by this model.

        - `cache_read: number`

          Number of cache read tokens consumed by this model.

        - `input: number`

          Number of input tokens consumed by this model.

        - `output: number`

          Number of output tokens generated by this model.

    - `organization_id: string`

      ID of the organization that owns the Claude Code usage.

    - `terminal_type: string`

      Type of terminal or environment where Claude Code was used.

    - `tool_actions: map[object]`

      Counts of accepted and rejected tool action proposals, keyed by tool type.

      - `accepted: number`

        Number of tool action proposals that the user accepted.

      - `rejected: number`

        Number of tool action proposals that the user rejected.

    - `subscription_type: optional "enterprise" or "team" or null`

      Subscription tier for subscription customers. `null` for API customers.

      - `"enterprise"`

      - `"team"`

  - `has_more: boolean`

    `true` if more records are available beyond the current page.

  - `next_page: string or null`

    Opaque cursor token for fetching the next page of results, or `null` if no more pages are available.
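
One way to collect every record for a day is to pass `next_page` back as `page` until it comes back `null`. The sketch below reuses the URL and headers from the Example section. The `fetch_all_pages` helper is hypothetical, and it assumes that matching the `next_page` key with `sed` is sufficient in place of a full JSON parser.

```bash
# Hypothetical helper: print the raw JSON body of every page for one day.
fetch_all_pages() {
  local day="$1" cursor="" body

  while :; do
    # Rebuild the query arguments; 1000 is the documented maximum limit.
    set -- -d "starting_at=$day" -d 'limit=1000'
    if [ -n "$cursor" ]; then
      # URL-encode the cursor, since it can contain characters such as "=".
      set -- "$@" --data-urlencode "page=$cursor"
    fi

    # --fail makes curl exit non-zero on HTTP errors, which ends the loop.
    body=$(curl -sS --fail -G \
      https://api.anthropic.com/v1/organizations/usage_report/claude_code \
      -H 'anthropic-version: 2026-10-21' \
      -H "Authorization: Bearer $ANTHROPIC_API_KEY" \
      "$@") || return 1
    printf '%s\n' "$body"

    # Assumption: text matching is enough here. A null next_page has no
    # quoted value, so the match is empty and the loop stops.
    cursor=$(printf '%s\n' "$body" |
      sed -n 's/.*"next_page":[[:space:]]*"\([^"]*\)".*/\1/p')
    [ -n "$cursor" ] || break
  done
}
```

For example, `fetch_all_pages 2025-08-08 > pages.json` writes the page bodies back to back. The cursor is opaque, so the sketch forwards it unchanged rather than decoding it.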

## Example

```bash
curl -G https://api.anthropic.com/v1/organizations/usage_report/claude_code \
    -H 'anthropic-version: 2026-10-21' \
    -H "Authorization: Bearer $ANTHROPIC_API_KEY" \
    -d 'starting_at=2026-07-01'
```

### Response (200)

```json
{
  "data": [
    {
      "actor": {
        "email_address": "user@example.com",
        "type": "user_actor"
      },
      "core_metrics": {
        "commits_by_claude_code": 8,
        "lines_of_code": {
          "added": 342,
          "removed": 128
        },
        "num_sessions": 15,
        "pull_requests_by_claude_code": 2
      },
      "customer_type": "api",
      "date": "2025-08-08T00:00:00Z",
      "is_remote": false,
      "model_breakdown": [
        {
          "estimated_cost": {
            "amount": 186,
            "currency": "USD"
          },
          "model": "claude-opus-5-5",
          "tokens": {
            "cache_creation": 2340,
            "cache_read": 8790,
            "input": 45230,
            "output": 12450
          }
        },
        {
          "estimated_cost": {
            "amount": 42,
            "currency": "USD"
          },
          "model": "claude-sonnet-5-5",
          "tokens": {
            "cache_creation": 890,
            "cache_read": 3420,
            "input": 23100,
            "output": 5680
          }
        }
      ],
      "organization_id": "12345678-1234-5678-1234-567812345678",
      "terminal_type": "iTerm.app",
      "tool_actions": {
        "edit_tool": {
          "accepted": 25,
          "rejected": 3
        },
        "multi_edit_tool": {
          "accepted": 12,
          "rejected": 1
        },
        "notebook_edit_tool": {
          "accepted": 5,
          "rejected": 2
        },
        "write_tool": {
          "accepted": 8,
          "rejected": 0
        }
      },
      "subscription_type": "enterprise"
    }
  ],
  "has_more": true,
  "next_page": "page_MjAyNS0wNS0xNFQwMDowMDowMFo="
}
```
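
The response reports costs in minor currency units and tool actions as raw counts, so a dashboard typically derives totals and rates itself. The following is a minimal sketch, assuming every `estimated_cost` is in USD (100 cents per dollar) and defining the acceptance rate as `accepted / (accepted + rejected)` across all tools. The `summarize_report` helper is hypothetical, and it matches keys as text; a JSON parser such as `jq` would be more robust.

```bash
# Hypothetical helper: read a response body on stdin and print a summary.
summarize_report() {
  # Extract each numeric field of interest as a "key: value" line.
  grep -Eo '"(amount|accepted|rejected)":[[:space:]]*[0-9.]+' |
    tr -d '"' |
    awk -F: '
      { total[$1] += $2 }
      END {
        # Assumption: all amounts are USD cents.
        printf "estimated cost: %.2f USD\n", total["amount"] / 100

        # Skip the rate when no proposals were accepted or rejected.
        decided = total["accepted"] + total["rejected"]
        if (decided > 0)
          printf "acceptance rate: %.1f%%\n", 100 * total["accepted"] / decided
      }'
}
```

For the sample response, the amounts sum to 186 + 42 = 228 cents, and 50 of 56 proposals were accepted, so `summarize_report < response.json` prints `estimated cost: 2.28 USD` and `acceptance rate: 89.3%`.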