---
title: Get Compliance Settings
url: https://platform.claude.com/docs/en/api/beta/organization/compliance_settings/retrieve
---

# Get Compliance Settings

**GET** `/v1/organizations/compliance_settings`

Retrieve your organization's Compliance Settings.

Compliance Settings is a singleton resource: each organization has exactly
one, so the path takes no identifier. The `state` field reports whether the
Compliance API is enabled. For an organization that has a parent
organization, `state` is inherited from the parent's configuration, except
that it is `enabled` whenever the Compliance API is turned on for the
organization itself.
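
The inheritance rule can be sketched as a small function. This is one reading of the rule, not the server's logic: the name `effective_state` and its two arguments are hypothetical, and the API returns only the resolved value.

```bash
# Hypothetical model of how `state` is resolved (not an API call).
# $1: the organization's own setting ("enabled" or "disabled")
# $2: the parent's setting; omit it when there is no parent organization
effective_state() {
  own="$1"
  parent="${2:-}"
  if [ "$own" = "enabled" ] || [ -z "$parent" ]; then
    # Enabled on its own, or no parent to inherit from.
    echo "$own"
  else
    # Otherwise the parent's configuration applies.
    echo "$parent"
  fi
}

effective_state disabled enabled   # prints "enabled" (inherited)
effective_state enabled disabled   # prints "enabled" (on by itself)
```

Under this reading, an `enabled` response alone does not tell you whether the setting came from the organization or from its parent.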

## Headers

- `"anthropic-version": optional string`

  The version of the Claude API you want to use.

  Read more about [versioning and our version history](https://platform.claude.com/docs/en/api/versioning?sdk=http).

- `"anthropic-beta": optional array of AnthropicBeta`

  Send `efs-2026-10-01` in this header to use this endpoint's beta features: additional parameters, accepted values, and response fields.

  - `string`

  - `"computer-use-2024-10-22"`

  - `"computer-use-2025-01-24"`

  - `"output-128k-2025-02-19"`

  - `"mcp-client-2025-04-04"`

  - `"mcp-client-2025-11-20"`

  - `"dev-full-thinking-2025-05-14"`

  - `"interleaved-thinking-2025-05-14"`

  - `"code-execution-2025-05-22"`

  - `"context-1m-2025-08-07"`

  - `"context-management-2025-06-27"`

  - `"model-context-window-exceeded-2025-08-26"`

  - `"fast-mode-2026-02-01"`

  - `"output-300k-2026-03-24"`

  - `"user-profiles-2026-03-24"`

  - `"user-profiles-2026-08-18"`

  - `"user-profiles-2026-09-04"`

  - `"advisor-tool-2026-03-01"`

  - `"managed-agents-2026-04-01"`

  - `"dreaming-2026-04-21"`

  - `"thinking-token-count-2026-05-13"`

  - `"server-side-fallback-2026-06-01"`

  - `"server-side-fallback-2026-07-01"`

  - `"fallback-credit-2026-06-01"`

  - `"fallback-credit-2026-07-01"`

  - `"agent-memory-2026-07-22"`

  - `"mid-conversation-tool-changes-2026-07-01"`

  - `"compact-2026-01-12"`

  - `"computer-use-2025-11-24"`

  - `"mcp-tunnels-2026-06-22"`

  - `"structured-outputs-2025-11-13"`

  - `"task-budgets-2026-03-13"`

  - `"thinking-display-updates-2026-08-18"`

  - `"mid-conversation-output-config-2026-07-01"`

  - `"thinking-binding-controls-2026-08-01"`

  - `"mid-conversation-system-clear-at-2026-08-21"`

  - `"compact-2026-09-04"`

  - `"inline-tools-2026-09-15"`

  - `"mcp-client-2026-09-15"`

  - `"ce-plugins-2026-09-01"`

  - `"spend-limit-reads-2026-09-26"`

  - `"telemetry-destinations-2026-08-11"`

  - `"webhooks-2026-10-07"`

  - `"admin-user-sign-out-2026-10-08"`

  - `"message-threads-2026-08-12"`

  - `"analytics-usage-cost-2026-08-24"`

  - `"experimental-claude-tag-2026-10-21"`

  - `"admin-ip-allowlist-2026-10-22"`

  - `"ce-claude-code-managed-settings-2026-10-06"`

  - `"ce-connectors-2026-09-16"`

  - `"ce-project-tags-2026-10-09"`

  - `"efs-2026-10-01"`

  - `"google-managed-data-controls-2026-09-01"`

  - `"mcp-client-2026-11-21"`

  - `"platform-efs-attestation-2026-11-05"`

  - `"resumption-2026-10-08"`

  - `"thinking-display-titles-2026-12-01"`

  - `"user-profiles-billing-2026-10-01"`
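
Because `anthropic-beta` is an array, a request may carry more than one value. A minimal sketch of building the header, assuming the values are sent as a single comma-separated list; the helper name `beta_header` is hypothetical.

```bash
# Hypothetical helper: join beta names into one header line.
# Assumption: multiple values are sent comma-separated.
beta_header() {
  # The subshell keeps the IFS change from leaking to the caller.
  ( IFS=,; printf 'anthropic-beta: %s\n' "$*" )
}

beta_header efs-2026-10-01
# prints "anthropic-beta: efs-2026-10-01"
```

The result can be passed to curl as `-H "$(beta_header efs-2026-10-01)"`.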

## Returns

- `BetaComplianceSettings object`

  - `type: "compliance_settings"`

    default: compliance_settings

  - `state: BetaComplianceSettingsState`

    Whether the Compliance API is enabled for this organization.

    - `BetaComplianceSettingsStateEnabled object`

      - `type: "enabled"`

        default: enabled

    - `BetaComplianceSettingsStateDisabled object`

      - `type: "disabled"`

        default: disabled

  - `access_transparency: optional BetaAccessTransparency`

    Read-only. Whether Access Transparency is on for the organization. Returned only when the request sends the `anthropic-beta: efs-2026-10-01` header and Access Transparency is available to the organization; otherwise omitted.

    If the status can't be read, a request to get Compliance Settings returns an error. An update still saves, but its response reports `disabled` regardless of the real status, so get the settings again to confirm it.

    - `type: "disabled" or "enabled"`

      - `"disabled"`

      - `"enabled"`
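
Since `access_transparency` can be omitted, a client has three cases to tell apart, not two. A minimal sketch, assuming `type` is the first key in the object; the function name and the `omitted` label are hypothetical and are not returned by the API.

```bash
# Hypothetical helper: read a response body on stdin and print
# "enabled", "disabled", or "omitted" (a local label, not an API value).
access_transparency_status() {
  # Assumption: "type" is the first key in the access_transparency object.
  value=$(tr -d ' \t\r\n' |
    sed -n 's/.*"access_transparency":{"type":"\([a-z]*\)".*/\1/p')
  echo "${value:-omitted}"
}

echo '{"state": {"type": "enabled"}, "type": "compliance_settings"}' |
  access_transparency_status   # prints "omitted"
```

An omitted field should not be read as `disabled`: it can also mean the beta header was not sent. The text match keeps the sketch free of dependencies; a JSON parser such as `jq` is more robust.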

## Example

```bash
curl https://api.anthropic.com/v1/organizations/compliance_settings \
    -H 'anthropic-version: 2026-10-21' \
    -H 'anthropic-beta: efs-2026-10-01' \
    -H "Authorization: Bearer $ANTHROPIC_API_KEY"
```

### Response (200)

```json
{
  "state": {
    "type": "enabled"
  },
  "type": "compliance_settings",
  "access_transparency": {
    "type": "disabled"
  }
}
```
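
A script that only needs to know whether the Compliance API is on might wrap the request and read `state.type`. A minimal sketch, assuming `type` is the first key in `state`; the function name and its exit codes are hypothetical conventions.

```bash
# Hypothetical helper. Exit codes (a local convention):
#   0 = enabled, 1 = disabled, 2 = request failed or state not recognized
compliance_api_enabled() {
  # --fail makes curl exit non-zero on HTTP 400 and above.
  body=$(curl --silent --show-error --fail \
    https://api.anthropic.com/v1/organizations/compliance_settings \
    -H 'anthropic-version: 2026-10-21' \
    -H "Authorization: Bearer $ANTHROPIC_API_KEY") || return 2

  # Assumption: "type" is the first key in the state object.
  state=$(printf '%s' "$body" | tr -d ' \t\r\n' |
    sed -n 's/.*"state":{"type":"\([a-z]*\)".*/\1/p')

  case "$state" in
    enabled) return 0 ;;
    disabled) return 1 ;;
    *) return 2 ;;
  esac
}
```

A separate exit code for failures keeps a network or authentication error from being mistaken for `disabled`.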

## Example (Claude Platform on AWS)

```bash
curl "https://aws-external-anthropic.$AWS_REGION.api.aws/v1/organizations/compliance_settings" \
    -H 'anthropic-version: 2026-10-21' \
    --aws-sigv4 "aws:amz:$AWS_REGION:aws-external-anthropic" \
    --user "$AWS_ACCESS_KEY_ID:$AWS_SECRET_ACCESS_KEY" \
    -H "x-amz-security-token: $AWS_SESSION_TOKEN" \
    -H "anthropic-workspace-id: $ANTHROPIC_AWS_WORKSPACE_ID"
```
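
A session token exists only for temporary AWS credentials. A minimal sketch that sends `x-amz-security-token` only when a token is set; the function name is hypothetical.

```bash
# Hypothetical wrapper around the same request.
get_compliance_settings_aws() {
  # Collect the common curl arguments in the positional parameters.
  set -- -H 'anthropic-version: 2026-10-21' \
    --aws-sigv4 "aws:amz:$AWS_REGION:aws-external-anthropic" \
    --user "$AWS_ACCESS_KEY_ID:$AWS_SECRET_ACCESS_KEY" \
    -H "anthropic-workspace-id: $ANTHROPIC_AWS_WORKSPACE_ID"

  # Add the token header only when a session token is set.
  if [ -n "${AWS_SESSION_TOKEN:-}" ]; then
    set -- "$@" -H "x-amz-security-token: $AWS_SESSION_TOKEN"
  fi

  curl "https://aws-external-anthropic.$AWS_REGION.api.aws/v1/organizations/compliance_settings" "$@"
}
```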