---
title: Get Connector
url: https://platform.claude.com/docs/en/api/beta/organization/connectors/retrieve
---

# Get Connector

**GET** `/v1/organizations/connectors/{connector_id}`

Retrieve one of the organization's Connectors by ID.

Requesting a connector that the organization has removed returns `404`.

**Accepted credentials:** an Admin API key with the `read:connectors` or `read:org_audit` scope, or a Compliance Access Key with the `read:compliance_org_data` scope. The `read:compliance_org_data` scope is accepted only while the Compliance API is enabled.

Every request must include the beta header `anthropic-beta: ce-connectors-2026-09-16`. A request without it returns `404`, exactly as if the endpoint did not exist. The Connectors API is in beta and is available to Claude Enterprise organizations only. It is not available to Claude Platform (Claude Console) organizations, or to organizations with HIPAA readiness enabled.
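
Because a missing beta header and a removed connector both return `404`, it can help to send the header from one place so that the first cause is ruled out. The following is a minimal sketch, assuming `curl` is installed and `ANTHROPIC_API_KEY` holds one of the accepted credentials. The function name `get_connector` and its messages are hypothetical.

```bash
# Hypothetical helper: print the connector JSON on 200, otherwise report the status and fail.
get_connector() {
  local id="$1" response code body
  # -w appends the HTTP status code on its own line after the response body.
  response=$(curl -sS -w '\n%{http_code}' \
    "https://api.anthropic.com/v1/organizations/connectors/${id}" \
    -H 'anthropic-version: 2026-10-21' \
    -H 'anthropic-beta: ce-connectors-2026-09-16' \
    -H "Authorization: Bearer ${ANTHROPIC_API_KEY}") || return 1
  code=$(printf '%s\n' "$response" | tail -n 1)  # last line: status code
  body=$(printf '%s\n' "$response" | sed '$d')   # all earlier lines: body
  case "$code" in
    200) printf '%s\n' "$body" ;;
    # The beta header is always sent above, so a 404 here has some other cause.
    404) echo "connector ${id} not found (it may have been removed)" >&2; return 1 ;;
    *)   echo "unexpected status ${code}" >&2; return 1 ;;
  esac
}
```

Call it as `get_connector "$CONNECTOR_ID"`; a non-zero exit status signals any outcome other than `200`.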

## Path parameters

- `connector_id: string`

  ID of the Connector (prefixed `mcpsrv_`).

## Query parameters

- `organization_id: optional string`

  The organization to read, given as its UUID or its `org_`-prefixed ID. A value in neither form returns `400`.

  A `read:compliance_org_data` or `read:org_audit` key created for all of a parent organization's linked organizations may pass a child organization of that parent, which is then read instead of the organization the key was created in. An organization that is not a child of the key's parent, or one where the Connectors API is not available, returns `404`.

  Any other key may pass only its own organization's ID; another organization returns `404`. A key with no organization of its own must always pass `organization_id`.
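
A client can catch the malformed-value case locally before it becomes a `400`. This is a minimal sketch, assuming both ID forms are URL-safe and need no percent-encoding. The function `connector_url` and the IDs `mcpsrv_example` and `org_example` are hypothetical placeholders.

```bash
# Hypothetical helper: build the request URL, adding organization_id only when it is given.
connector_url() {
  local url="https://api.anthropic.com/v1/organizations/connectors/$1"
  local org="${2:-}"
  if [ -n "$org" ]; then
    case "$org" in
      org_?*) ;;  # tagged organization ID
      *)
        # Anything else must look like a UUID (8-4-4-4-12 hex digits).
        if ! printf '%s\n' "$org" | grep -Eqi '^[0-9a-f]{8}(-[0-9a-f]{4}){3}-[0-9a-f]{12}$'; then
          echo "organization_id must be a UUID or an org_ ID" >&2
          return 1
        fi
        ;;
    esac
    # Assumption: both forms are URL-safe, so the value is appended as-is.
    url="${url}?organization_id=${org}"
  fi
  printf '%s\n' "$url"
}

# Placeholder IDs, for illustration only.
connector_url mcpsrv_example org_example
```

The check covers only the shape of the value. Whether the key may read that organization is decided by the server.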

## Headers

- `"anthropic-beta": array of AnthropicBeta`

  This endpoint is in beta: requests must send `ce-connectors-2026-09-16` in this header.

  - `string`

  - `"computer-use-2024-10-22"`

  - `"computer-use-2025-01-24"`

  - `"output-128k-2025-02-19"`

  - `"mcp-client-2025-04-04"`

  - `"mcp-client-2025-11-20"`

  - `"dev-full-thinking-2025-05-14"`

  - `"interleaved-thinking-2025-05-14"`

  - `"code-execution-2025-05-22"`

  - `"context-1m-2025-08-07"`

  - `"context-management-2025-06-27"`

  - `"model-context-window-exceeded-2025-08-26"`

  - `"fast-mode-2026-02-01"`

  - `"output-300k-2026-03-24"`

  - `"user-profiles-2026-03-24"`

  - `"user-profiles-2026-08-18"`

  - `"user-profiles-2026-09-04"`

  - `"advisor-tool-2026-03-01"`

  - `"managed-agents-2026-04-01"`

  - `"dreaming-2026-04-21"`

  - `"thinking-token-count-2026-05-13"`

  - `"server-side-fallback-2026-06-01"`

  - `"server-side-fallback-2026-07-01"`

  - `"fallback-credit-2026-06-01"`

  - `"fallback-credit-2026-07-01"`

  - `"agent-memory-2026-07-22"`

  - `"mid-conversation-tool-changes-2026-07-01"`

  - `"compact-2026-01-12"`

  - `"computer-use-2025-11-24"`

  - `"mcp-tunnels-2026-06-22"`

  - `"structured-outputs-2025-11-13"`

  - `"task-budgets-2026-03-13"`

  - `"thinking-display-updates-2026-08-18"`

  - `"mid-conversation-output-config-2026-07-01"`

  - `"thinking-binding-controls-2026-08-01"`

  - `"mid-conversation-system-clear-at-2026-08-21"`

  - `"compact-2026-09-04"`

  - `"inline-tools-2026-09-15"`

  - `"mcp-client-2026-09-15"`

  - `"ce-plugins-2026-09-01"`

  - `"spend-limit-reads-2026-09-26"`

  - `"telemetry-destinations-2026-08-11"`

  - `"webhooks-2026-10-07"`

  - `"admin-user-sign-out-2026-10-08"`

  - `"message-threads-2026-08-12"`

  - `"analytics-usage-cost-2026-08-24"`

  - `"experimental-claude-tag-2026-10-21"`

  - `"admin-ip-allowlist-2026-10-22"`

  - `"ce-claude-code-managed-settings-2026-10-06"`

  - `"ce-connectors-2026-09-16"`

  - `"ce-project-tags-2026-10-09"`

  - `"efs-2026-10-01"`

  - `"google-managed-data-controls-2026-09-01"`

  - `"mcp-client-2026-11-21"`

  - `"platform-efs-attestation-2026-11-05"`

  - `"resumption-2026-10-08"`

  - `"thinking-display-titles-2026-12-01"`

  - `"user-profiles-billing-2026-10-01"`
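
Since the header is typed as an array, a request may need to carry the required value alongside others. This is a minimal sketch, assuming the array is sent as one comma-separated header value. The function `beta_header` is hypothetical, and the extra beta in the last line is only an illustration.

```bash
# Hypothetical helper: always include the required beta, then append any extras.
beta_header() {
  local value="ce-connectors-2026-09-16" extra
  for extra in "$@"; do
    # Assumption: multiple values are joined with commas in a single header.
    value="${value},${extra}"
  done
  printf 'anthropic-beta: %s\n' "$value"
}

beta_header ce-plugins-2026-09-01
# prints: anthropic-beta: ce-connectors-2026-09-16,ce-plugins-2026-09-01
```

Pass the result to curl as `-H "$(beta_header)"`.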

## Returns

- `BetaConnector object`

  A remote MCP server the organization has added. `enabled` is false exactly when
  `tool_policies` has a `*` entry of `blocked`, and `installation_source` is
  `directory` exactly when `directory_connector` is set.

  - `type: "connector"`

    Object type. Always `connector`.

    default: connector

  - `id: string`

    Tagged ID of the connector (`mcpsrv_` prefix).

  - `created_at: string`

    RFC 3339 datetime string: when the organization added the connector.

    format: date-time

  - `created_by: BetaConnectorUserActor or BetaConnectorAPIActor or BetaConnectorSystemActor or null`

    Who added the connector: a `user_actor` for a member, an `api_actor` for an Admin API key, or a `system_actor` for an automated Anthropic process (see its `service`). null when this is not known, which happens in two cases: the connector is at the URL of one of the default connectors Anthropic adds to organizations and was added before 2026-07-01 UTC, so either Anthropic or a member may have added it; or, rarely, the account that added it no longer exists. A `user_actor`'s `name` and `email_address` are null once the person has left the organization or deleted their account.

    - `BetaConnectorUserActor object`

      A member of the organization, by identity only: their user ID, name and
      email address.

      - `type: "user_actor"`

        Actor type. Always `user_actor`.

        default: user_actor

      - `email_address: string or null`

        The member's email address; null once the member has left the organization or deleted their account.

      - `name: string or null`

        The member's full name; null if not set, or once the member has left the organization or deleted their account.

      - `user_id: string`

        Tagged ID of the user (`user_` prefix).

    - `BetaConnectorAPIActor object`

      The Admin API key that acted, identified by its ID.

      - `type: "api_actor"`

        Actor type. Always `api_actor`.

        default: api_actor

      - `api_key_id: string`

        Tagged ID of the API key (`apikey_` prefix).

    - `BetaConnectorSystemActor object`

      An automated Anthropic process, acting without a member or an API key.

      - `type: "system_actor"`

        Actor type. Always `system_actor`.

        default: system_actor

      - `service: string or null`

        Which Anthropic process acted: `default-connectors`, which adds an organization's default connectors, or `connector-migration`, which turned the organization's earlier Google integrations (Gmail, Google Calendar, Google Drive) into connectors. Always set on a Connector.

  - `directory_connector: BetaDirectoryConnector or null`

    The directory listing the connector was added from; null for a custom connector.

    - `type: "directory_connector"`

      Object type. Always `directory_connector`.

      default: directory_connector

    - `id: string`

      Tagged ID of the directory listing (`mcpd_` prefix). It is the same for every organization and distinct from the `mcpsrv_` ID of an organization's enabled connector.

    - `description: string or null`

      The listing's one-line description; null when the listing gives none, or once delisted.

    - `directory_url: string or null`

      The listing's page in the connector directory on claude.ai; null when the listing has no page yet, or once delisted.

    - `name: string or null`

      The listing's display name as members see it. Once the directory no longer lists the connector, this is the last name the directory gave it, or null.

    - `url: string or null`

      The origin (`scheme://host[:port]`) of the server's URL, never its path or query; null when the listing has no fixed URL (none, or one chosen at enable time), or once delisted.

  - `enabled: boolean`

    The owner's on/off switch: false exactly when `tool_policies` has a `*` entry of `blocked`.

  - `installation_source: "custom" or "directory"`

    `directory` when added from a directory listing, otherwise `custom`.

    - `"custom"`

    - `"directory"`

  - `managed_auth: boolean`

    Whether managed sign-in through the organization's identity provider is on.

  - `name: string or null`

    Display name; null when it cannot currently be read.

  - `tool_policies: array of BetaConnectorToolPolicy`

    The most permissive setting the owner lets members choose for each tool. A tool without an entry is unrestricted. The `*` entry comes first, followed by entries ordered by `tool_name`; each name appears once.

    - `max_permission: "allow" or "ask" or "blocked"`

      The most permissive setting a member may choose for the tool: `allow` (Claude calls it without asking), `ask` (the member approves each call) or `blocked` (the tool cannot be used).

      - `"allow"`

      - `"ask"`

      - `"blocked"`

    - `tool_name: string`

      The tool's name, or `*` for the connector-wide default.

  - `updated_at: string`

    RFC 3339 datetime string: when the connector's name, URL or other settings last changed. Setting a tool restriction alone does not change it.

    format: date-time

  - `updated_by: BetaConnectorUserActor or BetaConnectorAPIActor or null`

    Who last changed the connector's own settings; null if no one has changed them yet, or if Anthropic made the last change. A `user_actor`'s `name` and `email_address` follow the same rule as on `created_by`.

    - `BetaConnectorUserActor object`

      A member of the organization, by identity only: their user ID, name and
      email address.

    - `BetaConnectorAPIActor object`

      The Admin API key that acted, identified by its ID.

  - `url: string or null`

    The origin (`scheme://host[:port]`) of the connector's URL, never its path or query; null when the stored URL has no publishable origin.
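
The `tool_policies` rules can be read as a lookup for one tool's ceiling. The following is a minimal sketch of one such reading, not the server's logic. It assumes that a `*` entry of `blocked` blocks every tool, that a tool's own entry otherwise takes precedence over `*`, that `*` applies to tools with no entry of their own, and that "unrestricted" corresponds to `allow`. The function `max_permission_for` and the tool names are hypothetical.

```bash
# Hypothetical helper: read "tool_name<TAB>max_permission" lines on stdin
# and print the ceiling for the tool named in $1.
max_permission_for() {
  awk -F '\t' -v tool="$1" '
    $1 == "*"  { fallback = $2 }
    $1 == tool { exact = $2 }
    END {
      # Assumed precedence: connector off, own entry, "*" default, unrestricted.
      if (fallback == "blocked") { print "blocked" }
      else if (exact != "")      { print exact }
      else if (fallback != "")   { print fallback }
      else                       { print "allow" }
    }'
}

# Placeholder policies: "*" is ask, delete_file is blocked.
policies=$(printf '*\task\ndelete_file\tblocked\n')
printf '%s\n' "$policies" | max_permission_for delete_file  # prints: blocked
printf '%s\n' "$policies" | max_permission_for read_file    # prints: ask
```

With `jq` available, the input lines can be produced from a response using `jq -r '.tool_policies[] | [.tool_name, .max_permission] | @tsv'`.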

## Example

```bash
# Requires CONNECTOR_ID (an mcpsrv_ ID) and ANTHROPIC_API_KEY to be set.
curl "https://api.anthropic.com/v1/organizations/connectors/$CONNECTOR_ID" \
    -H 'anthropic-version: 2026-10-21' \
    -H 'anthropic-beta: ce-connectors-2026-09-16' \
    -H "Authorization: Bearer $ANTHROPIC_API_KEY"
```

### Response (200)

```json
{
  "id": "id",
  "created_at": "2019-12-27T18:11:19.117Z",
  "created_by": {
    "email_address": "email_address",
    "name": "name",
    "type": "user_actor",
    "user_id": "user_id"
  },
  "directory_connector": {
    "id": "id",
    "description": "description",
    "directory_url": "directory_url",
    "name": "name",
    "type": "directory_connector",
    "url": "url"
  },
  "enabled": true,
  "installation_source": "custom",
  "managed_auth": true,
  "name": "name",
  "tool_policies": [
    {
      "max_permission": "allow",
      "tool_name": "tool_name"
    }
  ],
  "type": "connector",
  "updated_at": "2019-12-27T18:11:19.117Z",
  "updated_by": {
    "email_address": "email_address",
    "name": "name",
    "type": "user_actor",
    "user_id": "user_id"
  },
  "url": "url"
}
```
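
Several response fields are nullable, and `created_by` is a union keyed on `type`, so a consumer should branch on both. This is a minimal sketch, assuming `jq` is installed. The function `summarize_connector`, the fallback labels and the sample values are hypothetical.

```bash
# Hypothetical helper: read connector JSON on stdin and print a one-line summary.
summarize_connector() {
  jq -r '
    # Pick a label for any actor shape, including null.
    def actor:
      if . == null then "unknown"
      elif .type == "user_actor" then (.name // .email_address // .user_id)
      elif .type == "api_actor" then .api_key_id
      else (.service // "system")
      end;
    [ .id,
      (.name // "(unnamed)"),
      (if .enabled then "enabled" else "disabled" end),
      .installation_source,
      (.created_by | actor)
    ] | join(" | ")'
}

# Placeholder input, trimmed to the fields used above; the creator has left the organization.
sample='{"id":"mcpsrv_example","name":null,"enabled":true,"installation_source":"custom","created_by":{"type":"user_actor","name":null,"email_address":null,"user_id":"user_example"}}'
printf '%s\n' "$sample" | summarize_connector
# prints: mcpsrv_example | (unnamed) | enabled | custom | user_example
```

Falling back to `user_id` keeps the creator identifiable after `name` and `email_address` become null.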