---
title: Get Connector Request
url: https://platform.claude.com/docs/en/api/beta/organization/connector_requests/retrieve
---

# Get Connector Request

**GET** `/v1/organizations/connector_requests/{directory_connector_id}`

Retrieve the organization's Connector Request for one directory connector.

Returns `404` when no current member of the organization has asked for the connector.

**Accepted credentials:** an Admin API key with the `read:connectors` or `read:org_audit` scope, or a Compliance Access Key with the `read:compliance_org_data` scope. The `read:compliance_org_data` scope is accepted only while the Compliance API is enabled.

Every request must include the beta header `anthropic-beta: ce-connectors-2026-09-16`. A request without it returns `404`, exactly as if the endpoint did not exist. The Connectors API is in beta and is available to Claude Enterprise organizations only. It is not available to Claude Platform (Claude Console) organizations, or to organizations with HIPAA readiness enabled.
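
Because a missing beta header produces the same `404` status as a connector nobody has asked for, it can help to attach the header in one place. The following is a minimal sketch; the function name `connectors_get` is hypothetical, and it assumes `ANTHROPIC_API_KEY` holds one of the accepted credentials.

```bash
# Hypothetical helper: GET an API path with the required beta header attached.
# Assumes ANTHROPIC_API_KEY holds one of the accepted credentials.
connectors_get() {
  curl -sS "https://api.anthropic.com$1" \
    -H 'anthropic-version: 2026-10-21' \
    -H 'anthropic-beta: ce-connectors-2026-09-16' \
    -H "Authorization: Bearer $ANTHROPIC_API_KEY"
}
```

With a helper like this, a call such as `connectors_get "/v1/organizations/connector_requests/$DIRECTORY_CONNECTOR_ID"` rules out the missing header as the cause of a `404`.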

## Path parameters

- `directory_connector_id: string`

  ID of the connector's listing in the connector directory (prefixed `mcpd_`), the same ID as `directory_connector.id` on Connector Requests and Connector Request Blocks.
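
The path takes the directory listing ID (`mcpd_`), not the organization's own connector ID (`mcpsrv_`). A minimal sketch of a client-side check, where `connector_request_path` and the sample ID `mcpd_example` are hypothetical and only the prefix is checked:

```bash
# Hypothetical helper: print the request path for a directory connector ID.
# Checks only the mcpd_ prefix; it does not confirm that the listing exists.
connector_request_path() {
  case "$1" in
    mcpd_?*) printf '/v1/organizations/connector_requests/%s\n' "$1" ;;
    *)
      echo "expected a directory connector ID (mcpd_ prefix), got: $1" >&2
      return 1
      ;;
  esac
}

# mcpd_example is a placeholder, not a real listing ID.
connector_request_path mcpd_example
# /v1/organizations/connector_requests/mcpd_example
```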

## Query parameters

- `organization_id: optional string`

  For a `read:compliance_org_data` or `read:org_audit` key created for all of a parent organization's linked organizations, this selects a child organization of that parent to read instead of the organization the key was created in. Pass the organization's UUID or its `org_`-prefixed ID. A value in neither form returns `400`; an organization that is not a child of the key's parent, or one where the Connectors API is not available, returns `404`.

  Any other key may pass only its own organization's ID; another organization's ID returns `404`. A key with no organization of its own must always pass `organization_id`.
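
As a sketch of reading a child organization, the snippet below checks the shape of `organization_id` before sending it as a query parameter. The function names are hypothetical, and the pattern assumes a UUID in the usual hyphenated 8-4-4-4-12 form; the server's exact validation may differ.

```bash
# Hypothetical check: accept an org_-prefixed ID or a hyphenated UUID (assumed form).
is_valid_org_id() {
  printf '%s\n' "$1" |
    grep -Eq '^(org_.+|[0-9a-fA-F]{8}(-[0-9a-fA-F]{4}){3}-[0-9a-fA-F]{12})$'
}

# Hypothetical helper: $1 = directory connector ID, $2 = organization ID.
get_org_connector_request() {
  if ! is_valid_org_id "$2"; then
    echo "organization_id must be a UUID or an org_-prefixed ID: $2" >&2
    return 1
  fi
  # -G sends the --data-urlencode value in the query string of a GET request.
  curl -sS -G "https://api.anthropic.com/v1/organizations/connector_requests/$1" \
    --data-urlencode "organization_id=$2" \
    -H 'anthropic-version: 2026-10-21' \
    -H 'anthropic-beta: ce-connectors-2026-09-16' \
    -H "Authorization: Bearer $ANTHROPIC_API_KEY"
}
```

The local check can only catch malformed values (the `400` case). Whether the organization is a child of the key's parent is decided by the server.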

## Headers

- `"anthropic-beta": array of AnthropicBeta`

  This endpoint is in beta: requests must send `ce-connectors-2026-09-16` in this header.

  - `string`

  - `"computer-use-2024-10-22"`

  - `"computer-use-2025-01-24"`

  - `"output-128k-2025-02-19"`

  - `"mcp-client-2025-04-04"`

  - `"mcp-client-2025-11-20"`

  - `"dev-full-thinking-2025-05-14"`

  - `"interleaved-thinking-2025-05-14"`

  - `"code-execution-2025-05-22"`

  - `"context-1m-2025-08-07"`

  - `"context-management-2025-06-27"`

  - `"model-context-window-exceeded-2025-08-26"`

  - `"fast-mode-2026-02-01"`

  - `"output-300k-2026-03-24"`

  - `"user-profiles-2026-03-24"`

  - `"user-profiles-2026-08-18"`

  - `"user-profiles-2026-09-04"`

  - `"advisor-tool-2026-03-01"`

  - `"managed-agents-2026-04-01"`

  - `"dreaming-2026-04-21"`

  - `"thinking-token-count-2026-05-13"`

  - `"server-side-fallback-2026-06-01"`

  - `"server-side-fallback-2026-07-01"`

  - `"fallback-credit-2026-06-01"`

  - `"fallback-credit-2026-07-01"`

  - `"agent-memory-2026-07-22"`

  - `"mid-conversation-tool-changes-2026-07-01"`

  - `"compact-2026-01-12"`

  - `"computer-use-2025-11-24"`

  - `"mcp-tunnels-2026-06-22"`

  - `"structured-outputs-2025-11-13"`

  - `"task-budgets-2026-03-13"`

  - `"thinking-display-updates-2026-08-18"`

  - `"mid-conversation-output-config-2026-07-01"`

  - `"thinking-binding-controls-2026-08-01"`

  - `"mid-conversation-system-clear-at-2026-08-21"`

  - `"compact-2026-09-04"`

  - `"inline-tools-2026-09-15"`

  - `"mcp-client-2026-09-15"`

  - `"ce-plugins-2026-09-01"`

  - `"spend-limit-reads-2026-09-26"`

  - `"telemetry-destinations-2026-08-11"`

  - `"webhooks-2026-10-07"`

  - `"admin-user-sign-out-2026-10-08"`

  - `"message-threads-2026-08-12"`

  - `"analytics-usage-cost-2026-08-24"`

  - `"experimental-claude-tag-2026-10-21"`

  - `"admin-ip-allowlist-2026-10-22"`

  - `"ce-claude-code-managed-settings-2026-10-06"`

  - `"ce-connectors-2026-09-16"`

  - `"ce-project-tags-2026-10-09"`

  - `"efs-2026-10-01"`

  - `"google-managed-data-controls-2026-09-01"`

  - `"mcp-client-2026-11-21"`

  - `"platform-efs-attestation-2026-11-05"`

  - `"resumption-2026-10-08"`

  - `"thinking-display-titles-2026-12-01"`

  - `"user-profiles-billing-2026-10-01"`

## Returns

- `BetaConnectorRequest object`

  The requests the organization's current members made for one directory connector,
  gathered into one object. It has no ID of its own and is addressed by
  `directory_connector.id`.

  - `type: "connector_request"`

    Object type. Always `connector_request`.

    default: connector_request

  - `blocked: boolean`

    Whether a Connector Request Block is set on the connector, so that members cannot ask for it.

  - `connector_id: string or null`

    ID of the organization's Connector for this listing (prefixed `mcpsrv_`), regardless of how it was added; null while the organization has none, including after it has removed one.

  - `created_at: string`

    RFC 3339 datetime string: when the earliest of its current requesters asked.

    format: date-time

  - `directory_connector: BetaDirectoryConnector`

    The directory connector the members asked for.

    - `type: "directory_connector"`

      Object type. Always `directory_connector`.

      default: directory_connector

    - `id: string`

      Tagged ID of the directory listing (`mcpd_` prefix). The same for every organization; distinct from the `mcpsrv_` ID an organization's enabled connector has.

    - `description: string or null`

      The listing's one-line description; null when the listing gives none, or once delisted.

    - `directory_url: string or null`

      The listing's page in the connector directory on claude.ai; null when the listing has no page yet, or once delisted.

    - `name: string or null`

      The listing's display name as members see it. When the directory no longer lists the connector, this is the name the directory last gave it, or null.

    - `url: string or null`

      The origin (`scheme://host[:port]`) of the server's URL, never its path or query; null when the listing has no fixed URL (it has none, or the URL is chosen when the connector is enabled), or once delisted.

  - `latest_requested_at: string`

    RFC 3339 datetime string: when a member most recently asked.

    format: date-time

  - `resolution_id: string or null`

    Identifies the decision that `status` reports (prefixed `rsln_`). The value is the same for every requester that decision answered; it is null while `pending`, or when the decision was made before decisions had identifiers.

  - `resolved_at: string or null`

    RFC 3339 datetime string: when the decision that `status` reports was made; null while `pending`.

    format: date-time

  - `resolved_by: BetaConnectorRequestResolvedBy or null`

    Who made the decision that `status` reports: an `api_actor` for an Admin API key (identified even after the key is deleted), or a `user_actor` for an owner in claude.ai. It is null while `pending`, when the deciding owner has left the organization or deleted their account, or when Anthropic enabled the connector.

    - `BetaConnectorUserActor object`

      A member of the organization, by identity only: their user ID, name and
      email address.

      - `type: "user_actor"`

        Actor type. Always `user_actor`.

        default: user_actor

      - `email_address: string or null`

        The member's email address; null if the account was deleted.

      - `name: string or null`

        The member's full name; null if not set or the account was deleted.

      - `user_id: string`

        Tagged ID of the user (`user_` prefix).

    - `BetaConnectorAPIActor object`

      The Admin API key that acted, identified by its ID.

      - `type: "api_actor"`

        Actor type. Always `api_actor`.

        default: api_actor

      - `api_key_id: string`

        Tagged ID of the API key (`apikey_` prefix).

  - `status: BetaConnectorRequestStatus`

    `pending` while any member is waiting for a decision; otherwise the most recent decision, `approved` or `denied`, whether made through this API or in claude.ai. It reports the state of the requests, not whether the connector is currently enabled.

    - `"approved"`

    - `"denied"`

    - `"pending"`
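
Since `status` describes only the requests, it is best read together with `connector_id` and `blocked`. A minimal sketch follows; `summarize_request` and its wording are hypothetical, and it assumes a JSON null is passed as the literal string `null`.

```bash
# Hypothetical helper: $1 = status, $2 = connector_id, $3 = blocked.
# Assumes a JSON null arrives as the literal string "null".
summarize_request() {
  case "$1" in
    pending) decision="awaiting a decision" ;;
    approved | denied) decision="last decision: $1" ;;
    *)
      echo "unexpected status: $1" >&2
      return 1
      ;;
  esac

  # connector_id is null while the organization has no Connector for the listing.
  if [ "$2" = "null" ]; then
    connector="no connector in the organization"
  else
    connector="connector $2"
  fi

  # blocked is true when members cannot ask for the connector.
  if [ "$3" = "true" ]; then
    asking="requests blocked"
  else
    asking="requests allowed"
  fi

  printf '%s; %s; %s\n' "$decision" "$connector" "$asking"
}

# For example, an approved request whose connector was later removed.
summarize_request approved null false
# last decision: approved; no connector in the organization; requests allowed
```

The three arguments can be read from the response with a JSON tool such as `jq -r`, which prints `null` for null values.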

## Errors

Any method can also return the general [HTTP errors](https://platform.claude.com/docs/en/api/errors?sdk=http).

Each code below is the value of `error.details.error_code` in the response body.

- `too_many_connector_requests` (HTTP status 400)

  There are more connector requests than this endpoint can read in one call, and retrying will not help. The error message says which filter, if any, narrows the call.
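
One way to separate this error from other `400` responses is to inspect `error_code` as well as the HTTP status. This is a sketch: `classify_response`, its labels, and the trimmed sample body are hypothetical, and the text match assumes the `error_code` key and its value appear on the same line.

```bash
# Hypothetical helper: $1 = HTTP status, $2 = response body.
classify_response() {
  case "$1" in
    200) echo "ok" ;;
    400)
      # Simple text match; assumes the key and value share a line.
      if printf '%s\n' "$2" |
        grep -Eq '"error_code"[[:space:]]*:[[:space:]]*"too_many_connector_requests"'; then
        echo "too-many-requests-to-read"
      else
        echo "bad-request"
      fi
      ;;
    404) echo "not-found" ;;
    *) echo "other" ;;
  esac
}

# Trimmed, hypothetical body containing only error.details.error_code.
classify_response 400 '{"error":{"details":{"error_code":"too_many_connector_requests"}}}'
# too-many-requests-to-read
```

A caller that sees the `too-many-requests-to-read` label should stop rather than retry.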

## Example

```bash
# DIRECTORY_CONNECTOR_ID is the listing's mcpd_-prefixed ID.
curl "https://api.anthropic.com/v1/organizations/connector_requests/$DIRECTORY_CONNECTOR_ID" \
    -H 'anthropic-version: 2026-10-21' \
    -H 'anthropic-beta: ce-connectors-2026-09-16' \
    -H "Authorization: Bearer $ANTHROPIC_API_KEY"
```

### Response (200)

```json
{
  "blocked": true,
  "connector_id": "connector_id",
  "created_at": "2019-12-27T18:11:19.117Z",
  "directory_connector": {
    "id": "id",
    "description": "description",
    "directory_url": "directory_url",
    "name": "name",
    "type": "directory_connector",
    "url": "url"
  },
  "latest_requested_at": "2019-12-27T18:11:19.117Z",
  "resolution_id": "resolution_id",
  "resolved_at": "2019-12-27T18:11:19.117Z",
  "resolved_by": {
    "email_address": "email_address",
    "name": "name",
    "type": "user_actor",
    "user_id": "user_id"
  },
  "status": "approved",
  "type": "connector_request"
}
```
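
The sample response shows a `user_actor`, but `resolved_by` can also be an `api_actor` or null, so clients should branch on its `type`. A minimal sketch, where `describe_resolver` and the sample IDs are hypothetical and a null `resolved_by` is assumed to be passed as the string `null`:

```bash
# Hypothetical helper: $1 = resolved_by.type, $2 = user_id or api_key_id.
# Assumes a null resolved_by arrives as the literal string "null".
describe_resolver() {
  case "$1" in
    user_actor) echo "owner $2" ;;
    api_actor) echo "Admin API key $2" ;;
    null) echo "no recorded actor" ;;
    *)
      echo "unexpected actor type: $1" >&2
      return 1
      ;;
  esac
}

# apikey_example is a placeholder, not a real key ID.
describe_resolver api_actor apikey_example
# Admin API key apikey_example
```

With `jq`, the two arguments could come from `jq -r '.resolved_by.type'` and `jq -r '.resolved_by.user_id // .resolved_by.api_key_id'`.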