---
title: Get Connector Request Block
url: https://platform.claude.com/docs/en/api/beta/organization/connector_request_blocks/retrieve
---

# Get Connector Request Block

**GET** `/v1/organizations/connector_request_blocks/{directory_connector_id}`

Retrieve the organization's Connector Request Block for one directory connector.

Returns `404` when the connector is not blocked.

**Accepted credentials:** an Admin API key with the `read:connectors` or `read:org_audit` scope, or a Compliance Access Key with the `read:compliance_org_data` scope. The `read:compliance_org_data` scope is accepted only while the Compliance API is enabled.

Every request must include the beta header `anthropic-beta: ce-connectors-2026-09-16`. A request without it returns `404`, exactly as if the endpoint did not exist. The Connectors API is in beta and is available to Claude Enterprise organizations only. It is not available to Claude Platform (Claude Console) organizations, or to organizations with HIPAA readiness enabled.
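
Because a missing block is reported as `404`, the status code alone can serve as a blocked/not-blocked check. The following is a minimal sketch of that check. The function name `connector_block_status` is hypothetical, and the sketch assumes `ANTHROPIC_API_KEY` holds a key with one of the accepted scopes.

```bash
# Hypothetical helper: print whether a directory connector is blocked.
# Assumption: ANTHROPIC_API_KEY holds a key with an accepted scope.
connector_block_status() {
  local id="$1" code

  # -o /dev/null discards the body; -w prints only the HTTP status code.
  code=$(curl -sS -o /dev/null -w '%{http_code}' \
    "https://api.anthropic.com/v1/organizations/connector_request_blocks/${id}" \
    -H 'anthropic-version: 2026-10-21' \
    -H 'anthropic-beta: ce-connectors-2026-09-16' \
    -H "Authorization: Bearer ${ANTHROPIC_API_KEY}") || return 1

  case "$code" in
    200) echo "blocked" ;;
    404) echo "not blocked" ;;
    *)   echo "unexpected status: ${code}" >&2; return 1 ;;
  esac
}
```

The beta header is hard-coded on purpose: without it, every request returns `404`, and the helper would report every connector as "not blocked".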

## Path parameters

- `directory_connector_id: string`

  ID of the connector's listing in the connector directory (prefixed `mcpd_`). This is the same ID as `directory_connector.id` on Connector Requests and Connector Request Blocks.
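
A directory listing ID (`mcpd_`) is easy to confuse with the `mcpsrv_` ID of an enabled connector, so a client may want to check the prefix before sending a request. This is a minimal sketch; the function name `block_url` and the sample ID are hypothetical, and only the prefix is checked.

```bash
# Hypothetical helper: build the request URL for a directory connector ID.
block_url() {
  local id="$1"

  case "$id" in
    # Accept the mcpd_ prefix followed by at least one character.
    mcpd_?*) ;;
    *) echo "expected an mcpd_ ID, got: ${id}" >&2; return 1 ;;
  esac

  printf 'https://api.anthropic.com/v1/organizations/connector_request_blocks/%s\n' "$id"
}

# "mcpd_example" is a hypothetical placeholder, not a real listing ID.
block_url mcpd_example
```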

## Query parameters

- `organization_id: optional string`

  The organization to read, given as its UUID or its `org_`-prefixed ID.

  A `read:compliance_org_data` or `read:org_audit` key created for all of a parent organization's linked organizations may pass a child organization of that parent to read it instead of the organization the key was created in. A value that is neither a UUID nor an `org_`-prefixed ID returns `400`. An organization that is not a child of the key's parent, or where the Connectors API is not available, returns `404`.

  Any other key may pass only its own organization's ID; any other organization returns `404`. A key with no organization of its own must always pass `organization_id`.
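
The two accepted forms of `organization_id` can be checked locally to avoid a `400`. The sketch below is illustrative: the function name `block_url_for_org` and the sample IDs are hypothetical.

```bash
# Hypothetical helper: build the request URL with an organization_id query parameter.
block_url_for_org() {
  local id="$1" org="$2"
  # Matches a UUID (8-4-4-4-12 hex digits) or an org_-prefixed ID.
  local pattern='^([0-9a-fA-F]{8}(-[0-9a-fA-F]{4}){3}-[0-9a-fA-F]{12}|org_.+)$'

  if ! printf '%s\n' "$org" | grep -Eq "$pattern"; then
    echo "organization_id must be a UUID or an org_ ID, got: ${org}" >&2
    return 1
  fi

  printf 'https://api.anthropic.com/v1/organizations/connector_request_blocks/%s?organization_id=%s\n' \
    "$id" "$org"
}

# Both IDs are hypothetical placeholders.
block_url_for_org mcpd_example org_example
```

This check covers only the format. Whether the key may read that organization is decided by the API, which returns `404` when it may not.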

## Headers

- `"anthropic-beta": array of AnthropicBeta`

  This endpoint is in beta: requests must send `ce-connectors-2026-09-16` in this header.

  - `string`

  - `"computer-use-2024-10-22"`

  - `"computer-use-2025-01-24"`

  - `"output-128k-2025-02-19"`

  - `"mcp-client-2025-04-04"`

  - `"mcp-client-2025-11-20"`

  - `"dev-full-thinking-2025-05-14"`

  - `"interleaved-thinking-2025-05-14"`

  - `"code-execution-2025-05-22"`

  - `"context-1m-2025-08-07"`

  - `"context-management-2025-06-27"`

  - `"model-context-window-exceeded-2025-08-26"`

  - `"fast-mode-2026-02-01"`

  - `"output-300k-2026-03-24"`

  - `"user-profiles-2026-03-24"`

  - `"user-profiles-2026-08-18"`

  - `"user-profiles-2026-09-04"`

  - `"advisor-tool-2026-03-01"`

  - `"managed-agents-2026-04-01"`

  - `"dreaming-2026-04-21"`

  - `"thinking-token-count-2026-05-13"`

  - `"server-side-fallback-2026-06-01"`

  - `"server-side-fallback-2026-07-01"`

  - `"fallback-credit-2026-06-01"`

  - `"fallback-credit-2026-07-01"`

  - `"agent-memory-2026-07-22"`

  - `"mid-conversation-tool-changes-2026-07-01"`

  - `"compact-2026-01-12"`

  - `"computer-use-2025-11-24"`

  - `"mcp-tunnels-2026-06-22"`

  - `"structured-outputs-2025-11-13"`

  - `"task-budgets-2026-03-13"`

  - `"thinking-display-updates-2026-08-18"`

  - `"mid-conversation-output-config-2026-07-01"`

  - `"thinking-binding-controls-2026-08-01"`

  - `"mid-conversation-system-clear-at-2026-08-21"`

  - `"compact-2026-09-04"`

  - `"inline-tools-2026-09-15"`

  - `"mcp-client-2026-09-15"`

  - `"ce-plugins-2026-09-01"`

  - `"spend-limit-reads-2026-09-26"`

  - `"telemetry-destinations-2026-08-11"`

  - `"webhooks-2026-10-07"`

  - `"admin-user-sign-out-2026-10-08"`

  - `"message-threads-2026-08-12"`

  - `"analytics-usage-cost-2026-08-24"`

  - `"experimental-claude-tag-2026-10-21"`

  - `"admin-ip-allowlist-2026-10-22"`

  - `"ce-claude-code-managed-settings-2026-10-06"`

  - `"ce-connectors-2026-09-16"`

  - `"ce-project-tags-2026-10-09"`

  - `"efs-2026-10-01"`

  - `"google-managed-data-controls-2026-09-01"`

  - `"mcp-client-2026-11-21"`

  - `"platform-efs-attestation-2026-11-05"`

  - `"resumption-2026-10-08"`

  - `"thinking-display-titles-2026-12-01"`

  - `"user-profiles-billing-2026-10-01"`
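
Since the header is an array, a client that also sends other beta values still has to include the required one. A minimal sketch follows, assuming multiple values are sent as one comma-separated header value; the function name `beta_header` is hypothetical.

```bash
# Hypothetical helper: print an anthropic-beta header that always starts
# with the value this endpoint requires.
# Assumption: multiple beta values are joined with commas.
beta_header() {
  local required='ce-connectors-2026-09-16'
  local value="$required" extra

  for extra in "$@"; do
    # Skip the required value so it is not listed twice.
    if [ "$extra" != "$required" ]; then
      value="${value},${extra}"
    fi
  done

  printf 'anthropic-beta: %s\n' "$value"
}

beta_header ce-plugins-2026-09-01
```

The result can be passed to `curl` as `-H "$(beta_header)"`.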

## Returns

- `BetaConnectorRequestBlock object`

  Stops the organization's members from requesting one directory connector. The block has no ID of its own and is addressed by `directory_connector.id`.

  - `type: "connector_request_block"`

    Object type. Always `connector_request_block`.

    default: connector_request_block

  - `created_at: string`

    RFC 3339 datetime string: when the block was last set. Setting a block through this API when one already exists leaves this value unchanged. The value is updated when an owner again declines the connector with a block in claude.ai.

    format: date-time

  - `directory_connector: BetaDirectoryConnector`

    The blocked directory connector. When the connector directory does not show the listing to the organization, only `id` is set.

    - `type: "directory_connector"`

      Object type. Always `directory_connector`.

      default: directory_connector

    - `id: string`

      Tagged ID of the directory listing (`mcpd_` prefix). It is the same for every organization and is distinct from the `mcpsrv_` ID of an organization's enabled connector.

    - `description: string or null`

      The listing's one-line description; null when the listing has none or has been delisted.

    - `directory_url: string or null`

      URL of the listing's page in the connector directory on claude.ai; null when the listing has no page yet or has been delisted.

    - `name: string or null`

      The listing's display name as members see it. When the directory no longer lists the connector, this is the name the directory last gave it, or null.

    - `url: string or null`

      The origin (`scheme://host[:port]`) of the server's URL, never its path or query; null when the listing has no fixed URL (it has none, or the URL is chosen at enable time) or has been delisted.
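
Because `directory_connector.url` holds only an origin, a full server URL has to be reduced to its origin before the two can be compared. This is a minimal sketch: the function name `origin_of` and the sample URL are hypothetical, and it assumes a well-formed absolute URL as input.

```bash
# Hypothetical helper: reduce an absolute URL to scheme://host[:port].
# Assumption: the input contains "://".
origin_of() {
  local scheme="${1%%://*}"
  local rest="${1#*://}"

  rest="${rest%%[/?#]*}"   # drop the path, query, and fragment
  rest="${rest##*@}"       # drop any user:password@ prefix

  printf '%s://%s\n' "$scheme" "$rest"
}

# Hypothetical server URL.
origin_of 'https://mcp.example.com:8443/sse?team=1'
# → https://mcp.example.com:8443
```

The sketch does not normalize letter case or default ports, so a strict comparison may need to handle those separately.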

## Example

```bash
curl "https://api.anthropic.com/v1/organizations/connector_request_blocks/$DIRECTORY_CONNECTOR_ID" \
    -H 'anthropic-version: 2026-10-21' \
    -H 'anthropic-beta: ce-connectors-2026-09-16' \
    -H "Authorization: Bearer $ANTHROPIC_API_KEY"
```

### Response (200)

```json
{
  "created_at": "2019-12-27T18:11:19.117Z",
  "directory_connector": {
    "id": "id",
    "description": "description",
    "directory_url": "directory_url",
    "name": "name",
    "type": "directory_connector",
    "url": "url"
  },
  "type": "connector_request_block"
}
```
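
`directory_connector.name` can be null, so code that displays a block needs a fallback. One option is sketched here, assuming `jq` is installed; the function name `summarize_block` and the output wording are hypothetical.

```bash
# Hypothetical helper: read a response body on stdin and print a one-line summary.
# Assumption: jq is installed.
summarize_block() {
  # The // operator falls back to id when name is null or missing.
  jq -r '.directory_connector as $c
    | "\($c.name // $c.id): block last set at \(.created_at)"'
}
```

Pipe the response body into the helper, for example by appending `| summarize_block` to the `curl` command.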