---
title: Get Connector Usage
url: https://platform.claude.com/docs/en/api/beta/organization/analytics/connectors/list
---

# Get Connector Usage

**GET** `/v1/organizations/analytics/connectors`

Get per-connector usage for a given day or date range, with cursor-based pagination.

Returns connector usage metrics for the organization, sorted by connector
name by default. Connector names are normalized across their various
sources: for example, "Atlassian MCP server" and "mcp-atlassian" both
appear as "atlassian". Use `group_by[]` to break usage out per member, per
RBAC group, or per product surface, and `filter[]` to scope results; the
parameter descriptions list the supported dimensions. Available to
organizations on a Claude Enterprise plan. Requires an API key with the
`read:analytics` scope.

## Query parameters

- `date: optional string`

  UTC date in YYYY-MM-DD format. The day to get connector usage for. Data is typically available with a 1-day lag (varies by query; the error for a too-recent date names the latest available day) and may be revised by a few percent over the following days. No earlier than 2026-01-01.

  format: date

- `ending_date: optional string`

  UTC date in YYYY-MM-DD format. End of the date range (exclusive); only valid with `starting_date`. Data is typically available with a 1-day lag (varies by query; the error for a too-recent date names the latest available day), so this can be at most today. When omitted, it defaults to today, resolved once when the first page is served and reused for the rest of the pagination sequence. At most 366 days after `starting_date`.

  format: date

- `"filter[]": optional array of string`

  Filters as `dimension:value`, e.g. `filter[]=rbac_group_id:{id}`. Repeated entries are combined with OR within a dimension and with AND across dimensions. Supported dimensions on this endpoint and their value forms:

  - `connector_name` matches case-insensitively. A display name such as 'GitHub MCP' also matches its normalized stored form ('github'). For rows whose `connector_name` is an opaque connector id, the connector's display name (`connector_display_name`) also matches.

  - `product` is one of `chat_cowork_unified`, `chat`, `claude_code`, `cowork`, or `office_agent`. `chat_cowork_unified` is accepted only where Chat and Cowork unified is available.

  - `rbac_group_id` takes the tagged id (`rbac_group_...`, as emitted in responses and by the spend-limits API) or a bare group UUID, and matches users who held the group at any point during each covered UTC day (time-of-usage attribution).

  - `user_id` takes a tagged user id (`user_...`), as emitted in responses.

  An unsupported dimension returns 400. At most 100 entries.

  maxItems: 100

- `"group_by[]": optional array of BetaAnalyticsConnectorGroupBy`

  Dimensions to break results out by (e.g. `group_by[]=user_id`). Supported on this endpoint: `product`, `rbac_group_id`, `user_id`. Grouped rows carry the requested dimension values as additional fields and paginate like ungrouped responses via `next_page`; an unsupported dimension returns 400. `rbac_group_id` attributes a user to every group they held at any point during each covered UTC day, so grouped rows are not an exclusive partition and can sum above org-level totals. At most 100 entries.

  maxItems: 100

  - `"product"`

  - `"rbac_group_id"`

  - `"user_id"`

- `limit: optional number`

  Number of results per page (1-1000, default 100).

  minimum: 1, maximum: 1000

- `order: optional BetaAnalyticsOrder`

  Sort direction: `asc` or `desc`. Applies to `order_by`, or to the endpoint's default sort field when `order_by` is omitted. Defaults to `asc` for the default sort field and to `desc` when `order_by` names a metric (a top-N ranking).

  - `"asc"`

  - `"desc"`

- `order_by: optional string`

  Sort field. Supported on this endpoint: `connector_name` (the default), `distinct_user_count`, `read_call_count`, `unclassified_call_count`, `write_call_count`. An unsupported value returns 400. Sending `order_by=connector_name`, or `order` without `order_by`, returns 400 if the request also has `group_by[]` or a filter on `product`, `rbac_group_id`, or `user_id`. `read_call_count`, `write_call_count`, and `unclassified_call_count` return 400 when the requested dates include a day before 2026-05-29.

- `page: optional string`

  Opaque cursor from a previous response's `next_page` field.

- `starting_date: optional string`

  UTC date in YYYY-MM-DD format. Start of a date range (inclusive). Use either `date` or `starting_date`, not both. Data is typically available with a 1-day lag (varies by query; the error for a too-recent date names the latest available day) and may be revised by a few percent over the following days. No earlier than 2026-01-01.

  Enables rollup mode: one row per entity, aggregated over the whole range. Additive counters are summed across days. A distinct count is never summed where summing could double-count; instead, its range value is one of the following, as stated in each field's own description: recomputed exactly over the window, approximate with typical error under 2%, null, or (for creation-event counts, whose per-day values cannot overlap) a per-day sum that is itself exact.

  format: date
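
A minimal sketch of how `filter[]` entries combine. The two `product` entries are ORed together and then ANDed with the `connector_name` entry, and `group_by[]=user_id` yields per-user rows. The function name `github_usage_by_user` is hypothetical; the URL and headers are copied from this page's example.

```bash
# Hypothetical helper: one UTC day of "github" usage in chat OR Claude Code,
# broken out per user. Usage: github_usage_by_user YYYY-MM-DD
github_usage_by_user() {
  # -G appends the --data-urlencode pairs to the URL as a GET query string.
  curl -sS -G https://api.anthropic.com/v1/organizations/analytics/connectors \
    -H 'anthropic-version: 2026-10-21' \
    -H "Authorization: Bearer $ANTHROPIC_API_KEY" \
    --data-urlencode "date=$1" \
    --data-urlencode 'filter[]=connector_name:github' \
    --data-urlencode 'filter[]=product:chat' \
    --data-urlencode 'filter[]=product:claude_code' \
    --data-urlencode 'group_by[]=user_id'
}
```

The request deliberately omits `order`: sending it without `order_by` on a grouped request returns 400.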
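
The rules for `date`, `starting_date`, and `ending_date` can be checked before sending a request. This is a minimal client-side sketch, assuming well-formed YYYY-MM-DD input; the helpers `day_number` and `check_dates` and their messages are hypothetical. It does not check whether a date is too recent, since only the server knows the latest available day.

```bash
# Hypothetical helper: serial day number for a YYYY-MM-DD date.
# The epoch is arbitrary; only differences between results are meaningful.
day_number() {
  local y="${1%%-*}" rest="${1#*-}" m d
  m="${rest%%-*}"; d="${rest#*-}"
  m="${m#0}"; d="${d#0}"            # drop leading zeros so 08/09 are not octal
  if [ "$m" -le 2 ]; then           # count Jan/Feb as months 13/14 of last year
    y=$((y - 1)); m=$((m + 12))
  fi
  echo $((365 * y + y / 4 - y / 100 + y / 400 + (153 * (m - 3) + 2) / 5 + d))
}

# Hypothetical helper: print the first violated rule, or "ok".
# Usage: check_dates DATE STARTING_DATE ENDING_DATE (pass '' for omitted values)
check_dates() {
  local day="$1" start="$2" end="$3"
  local first="${day:-$start}"
  if [ -n "$day" ] && [ -n "$start" ]; then
    echo "use date or starting_date, not both"
  elif [ -n "$end" ] && [ -z "$start" ]; then
    echo "ending_date requires starting_date"
  elif [ -n "$first" ] && [ "$(day_number "$first")" -lt "$(day_number 2026-01-01)" ]; then
    echo "no earlier than 2026-01-01"
  elif [ -n "$end" ] && [ $(($(day_number "$end") - $(day_number "$start"))) -gt 366 ]; then
    echo "range exceeds 366 days"
  else
    echo "ok"
  fi
}

check_dates '' 2026-06-01 2026-07-01   # ok
check_dates '' '' 2026-07-01           # ending_date requires starting_date
```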
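
The interaction between `order` and `order_by` can be sketched as a small decision function. The name `effective_sort` and its arguments are hypothetical. On a scoped request (one with `group_by[]` or a filter on `product`, `rbac_group_id`, or `user_id`) the 400 applies to sending `order_by=connector_name`, or `order` without `order_by`.

```bash
# Hypothetical helper: print the expected "field direction" pair, or 400.
# Usage: effective_sort ORDER_BY ORDER SCOPED FIRST_DAY
#   ORDER_BY, ORDER: '' when omitted; SCOPED: yes or no; FIRST_DAY: YYYY-MM-DD
effective_sort() {
  local order_by="$1" order="$2" scoped="$3" first_day="$4"
  case "$order_by" in
    ''|connector_name)
      # A scoped request rejects order_by=connector_name, or order without order_by.
      if [ "$scoped" = yes ] && [ -n "$order_by$order" ]; then
        echo 400
      else
        echo "connector_name ${order:-asc}"
      fi ;;
    distinct_user_count)
      echo "$order_by ${order:-desc}" ;;
    read_call_count|write_call_count|unclassified_call_count)
      # Compare dates as YYYYMMDD integers against the 2026-05-29 cutoff.
      if [ "$(printf '%s' "$first_day" | tr -d '-')" -lt 20260529 ]; then
        echo 400
      else
        echo "$order_by ${order:-desc}"
      fi ;;
    *)
      echo 400 ;;  # unsupported sort field
  esac
}

effective_sort '' '' no 2026-06-10                 # connector_name asc
effective_sort write_call_count '' no 2026-06-10   # write_call_count desc
effective_sort '' desc yes 2026-06-10              # 400
```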
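
A small sketch of why distinct counts cannot be added across overlapping buckets, whether the buckets are RBAC groups from `group_by[]=rbac_group_id` or the days of a range. The sample ids and both function names are hypothetical, made up for illustration.

```bash
# Hypothetical sample: "user bucket" pairs. user_a held two groups that day.
pairs='user_a rbac_group_1
user_a rbac_group_2
user_b rbac_group_1'

# Each user counted once, regardless of bucket.
distinct_users() { awk '!seen[$1]++ { n++ } END { print n + 0 }'; }

# Sum of per-bucket distinct counts: each (user, bucket) pair counted once.
sum_of_buckets() { awk '!seen[$1, $2]++ { n++ } END { print n + 0 }'; }

printf '%s\n' "$pairs" | distinct_users   # 2
printf '%s\n' "$pairs" | sum_of_buckets   # 3
```

To get an organization-level or window-level distinct count, request it directly (ungrouped, or in rollup mode) rather than adding up rows.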

## Headers

- `"anthropic-version": optional string`

  The version of the Claude API you want to use.

  Read more in the [versioning documentation and version history](https://platform.claude.com/docs/en/api/versioning?sdk=http).

## Returns

- `data: array of BetaAnalyticsConnectorActivity`

  - `chat_metrics: BetaAnalyticsConnectorChatMetrics`

    Claude.ai activity metrics for a single connector on a given day.

    - `distinct_conversation_connector_used_count: number or null`

      Number of distinct conversations in which the connector was used. Approximate (typical error <2%) in date-range mode. Null on aggregated rows where a distinct count cannot be computed.

  - `claude_code_metrics: BetaAnalyticsConnectorClaudeCodeMetrics`

    Claude Code activity metrics for a single connector on a given day.

    - `distinct_session_connector_used_count: number or null`

      Number of distinct Claude Code sessions in which the connector was used. Approximate (typical error <2%) in date-range mode. Null on aggregated rows where a distinct count cannot be computed.

  - `connector_display_name: string or null`

    Human-readable display name for rows whose `connector_name` is an opaque connector id rather than a readable name, resolved at request time from the organization's connectors (including connectors that have since been removed). `connector_name` remains the row's stable key for sorting and pagination, and `filter[]=connector_name:{value}` also matches these rows by display name. Display names are not unique, and the same connector's claude.ai usage can appear under a separate row with a readable `connector_name`. Null when `connector_name` is already a readable name, when the id cannot be resolved to one of the organization's connectors, or when display-name resolution is not enabled for this organization.

  - `connector_name: string`

    Name of the connector. Some rows carry an opaque connector id here instead of a readable name; `connector_display_name` holds the resolved name for those rows.

  - `cowork_metrics: BetaAnalyticsConnectorCoworkMetrics`

    Cowork activity metrics for a single connector on a given day.

    - `distinct_session_connector_used_count: number or null`

      Number of distinct Cowork sessions in which the connector was used. Approximate (typical error <2%) in date-range mode. Null on aggregated rows where a distinct count cannot be computed.

  - `distinct_user_count: number`

    Number of distinct users who used the connector on the requested day or, in date-range mode, over the requested window. The date-range value is recomputed as an exact distinct count over the window, never a sum of per-day values.

  - `individual_auth_distinct_user_count: number or null`

    Number of distinct users whose use of this connector on the requested day ran on their own individual credential, connected through their own consent flow. Companion bucket to `managed_auth_distinct_user_count`, which carries the measurement, attribution, and null rules. Users whose requests used no stored credential count in neither bucket.

  - `managed_auth_distinct_user_count: number or null`

    Number of distinct users whose use of this connector on the requested day ran on Enterprise Managed Auth (an organization-managed credential provisioned through the organization's identity provider), read from the token record each request used.

    Null, never 0, in any of these cases: managed-auth reporting is not enabled for the organization; the value cannot be attributed to the row; no credentialed requests and no managed-token mint events (a managed credential being provisioned for a user's use of the connector) were observed that day; or the day predates 2026-07-01, the first day the backing data exists (forward-only data, no backfill).

    When credentialed requests or mint events were observed and attributed, both this field and `individual_auth_distinct_user_count` populate, reporting 0 for a bucket with no users. The two counts are independent, not a partition: a user whose requests that day used both kinds of credential counts in both.

    Mint events carry user attribution but not surface attribution. They count as observed auth activity on `user_id` and `rbac_group_id` cuts (attributed to the user the credential was provisioned for), but never on a cut that references `product` (group or filter).

    Date-range rollup mode (`starting_date`/`ending_date`) computes both fields exactly over the window (distinct users with at least one qualifying day) when the whole window starts on or after 2026-07-01; the null-versus-0 and mint-event rules then apply to the window in place of the day. A range starting earlier reports every managed-auth field as null, never a partial-window value.

  - `office_metrics: BetaAnalyticsConnectorOfficeMetrics`

    Office Agent activity metrics for a single connector on a given day, broken out by Office product.

    - `excel: BetaAnalyticsConnectorOfficeProductMetrics`

      Office Agent activity metrics for a single connector on a given day within one Office product.

      - `distinct_session_connector_used_count: number or null`

        Number of distinct Office Agent sessions in which the connector was used. Approximate (typical error <2%) in date-range mode. Null on aggregated rows where a distinct count cannot be computed.

    - `outlook: BetaAnalyticsConnectorOfficeProductMetrics`

      Office Agent activity metrics for a single connector on a given day within one Office product.

    - `powerpoint: BetaAnalyticsConnectorOfficeProductMetrics`

      Office Agent activity metrics for a single connector on a given day within one Office product.

    - `word: BetaAnalyticsConnectorOfficeProductMetrics`

      Office Agent activity metrics for a single connector on a given day within one Office product.

  - `read_call_count: number or null`

    Number of connector tool calls on the requested day whose trusted read-only annotation marked them read-only. Call count, not distinct users. Every call recorded on a classified surface lands in exactly one of `read_call_count`, `write_call_count`, or `unclassified_call_count`, so the three sum to the day's classified calls.

    Classification is forward-only per surface: claude.ai from 2026-06-01, Claude Code from 2026-05-30, Claude in Office from 2026-05-29, and Cowork from 2026-06-02 (calls from Cowork clients that predate annotation forwarding land in `unclassified_call_count`). Null, never 0, when the value cannot be stated: the read/write split is not enabled for this organization, or the day predates 2026-05-29.

    For a date-range total, sum the per-day values, but treat a window that extends before 2026-05-29 as null rather than summing only its covered days. Date-range rollup mode (`starting_date`/`ending_date`) applies both rules server-side.

  - `unclassified_call_count: number or null`

    Number of connector tool calls on the requested day with no trusted read-only annotation. The annotation is optional in the MCP spec and is discarded when connector access controls are active, so unclassified calls are common. Comparing this field with the other two buckets shows how much of the day's classified activity the read/write split actually covers. Call count, not distinct users. One of the three call-classification buckets; see `read_call_count` for the per-surface data-start dates, null conditions, and date-range guidance.

  - `write_call_count: number or null`

    Number of connector tool calls on the requested day whose trusted read-only annotation marked them not read-only. Call count, not distinct users. One of the three call-classification buckets; see `read_call_count` for the per-surface data-start dates, null conditions, and date-range guidance.

  - `chat_cowork_unified_metrics: optional BetaAnalyticsConnectorChatCoworkUnifiedMetrics or null`

    Connector use recorded while members had Chat and Cowork unified (Cowork's features inside claude.ai chat) turned on, split into chat conversations and Cowork sessions. A count is null in date-range mode where it cannot be computed. Omitted from the response where Chat and Cowork unified is not available.

    - `chat: BetaAnalyticsConnectorChatCoworkUnifiedChatMetrics`

      A connector's use in chat conversations recorded while members had
      Chat and Cowork unified turned on.

      - `distinct_conversation_connector_used_count: number or null`

        Same measure as `chat_metrics.distinct_conversation_connector_used_count`, for activity recorded while members had Chat and Cowork unified turned on. Approximate (typical error <2%) in date-range mode. Null on aggregated rows where a distinct count cannot be computed.

    - `sessions: BetaAnalyticsConnectorChatCoworkUnifiedSessionsMetrics`

      A connector's use in Cowork sessions recorded while members had
      Chat and Cowork unified turned on.

      - `distinct_session_connector_used_count: number or null`

        Same measure as `cowork_metrics.distinct_session_connector_used_count`, for activity recorded while members had Chat and Cowork unified turned on. Approximate (typical error <2%) in date-range mode. Null on aggregated rows where a distinct count cannot be computed.

  - `product: optional string or null`

    Product that produced this row's activity: one of `chat`, `claude_code`, `cowork`, `office_agent`, or `chat_cowork_unified` (Chat and Cowork unified). Present only when the request grouped by `product`. These are the canonical Cost & Usage product names; an `office_agent` row's per-surface breakdown is in its `office_metrics`. On `/plugins`, only `cowork`, `claude_code`, and `chat_cowork_unified` occur (the only surfaces with plugin attribution); on `/artifacts`, only `chat`, `claude_code`, `cowork`, and `chat_cowork_unified` occur (the surfaces that create artifacts); `/apps/chat/projects` does not support the product dimension (a `product` entry in `group_by[]` or `filter[]` there is rejected).

  - `rbac_group_id: optional string or null`

    Tagged RBAC group identifier (`rbac_group_...`), matching the spend-limits API spelling. Present only when the request grouped by `rbac_group_id`.

  - `rbac_group_name: optional string or null`

    Resolved RBAC group display name, alongside `rbac_group_id` when name resolution is available. Null if the group has been deleted or its name could not be resolved; `rbac_group_id` remains the stable key.

  - `user_id: optional string or null`

    Tagged user identifier (e.g. `user_...`). Present only when the request grouped by `user_id`.

- `next_page: string or null`

  Opaque cursor for the next page, or null if there are no more results.
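
A minimal pagination sketch: pass each response's `next_page` back as `page` until it is null. The functions `fetch_page` and `fetch_all_pages` are hypothetical, and extracting the cursor with `sed` assumes it contains no escaped quotes.

```bash
# Hypothetical helper: fetch one page. Usage: fetch_page DATE [CURSOR]
fetch_page() {
  # -f makes curl exit non-zero on HTTP errors such as 400.
  # The final expansion adds the page parameter only when a cursor is given.
  curl -fsS -G https://api.anthropic.com/v1/organizations/analytics/connectors \
    -H 'anthropic-version: 2026-10-21' \
    -H "Authorization: Bearer $ANTHROPIC_API_KEY" \
    --data-urlencode "date=$1" \
    --data-urlencode 'limit=1000' \
    ${2:+--data-urlencode "page=$2"}
}

# Hypothetical helper: print every page body for one day.
fetch_all_pages() {
  local cursor='' body
  while :; do
    body=$(fetch_page "$1" "$cursor") || return 1
    printf '%s\n' "$body"
    # Matches only a quoted cursor, so "next_page": null yields an empty string.
    # Assumption: the cursor contains no escaped quotes.
    cursor=$(printf '%s\n' "$body" |
      sed -n 's/.*"next_page": *"\([^"]*\)".*/\1/p')
    [ -n "$cursor" ] || break
  done
}
```

Where `jq` is installed, `jq -r '.next_page // empty'` is a more robust way to read the cursor.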
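
The date-range rule for `read_call_count`, `write_call_count`, and `unclassified_call_count` can be sketched as follows for clients that fetch day by day. The function `sum_call_counts` and the sample numbers are hypothetical, and propagating any per-day null to the total is an assumption.

```bash
# Hypothetical helper: total per-day call counts read from stdin, one per line.
# Usage: ... | sum_call_counts WINDOW_START_DATE
sum_call_counts() {
  awk -v start="$1" '
    $1 == "null" { unknown = 1 }   # assumption: one null day makes the total null
    { total += $1 }
    END {
      # ISO dates compare correctly as strings.
      if (unknown || start < "2026-05-29") print "null"
      else print total + 0
    }'
}

printf '12\n30\n' | sum_call_counts 2026-06-10   # 42
printf '12\n30\n' | sum_call_counts 2026-05-20   # null
```

Rollup mode applies the same window rule server-side, so a single `starting_date` request avoids this step.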
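
Because the three call buckets sum to the day's classified calls, one way to express how much of that activity the read/write split covers is the share of calls outside `unclassified_call_count`. This derived percentage is not an API field; `split_coverage` and the sample numbers are hypothetical.

```bash
# Hypothetical helper: integer percent of calls labeled read or write.
# Usage: split_coverage READ WRITE UNCLASSIFIED (each a number or "null")
split_coverage() {
  local reads="$1" writes="$2" unclassified="$3" total
  # Null means the value cannot be stated, so do not treat it as 0.
  case "$reads$writes$unclassified" in
    *null*) echo null; return 0 ;;
  esac
  total=$((reads + writes + unclassified))
  if [ "$total" -eq 0 ]; then
    echo null   # assumption: no calls means no meaningful share
  else
    echo $((100 * (reads + writes) / total))   # rounds down
  fi
}

split_coverage 60 15 25         # 75
split_coverage null null null   # null
```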

## Example

```bash
curl https://api.anthropic.com/v1/organizations/analytics/connectors \
    -H 'anthropic-version: 2026-10-21' \
    -H "Authorization: Bearer $ANTHROPIC_API_KEY"
```
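
The same request can be extended into a top-N ranking over a date range. This is a minimal sketch; the function name `top_connectors` and the limit of 10 are hypothetical choices.

```bash
# Hypothetical helper: top 10 connectors by distinct users over a range.
# Usage: top_connectors STARTING_DATE ENDING_DATE (end is exclusive)
top_connectors() {
  # order is omitted because it defaults to desc when order_by names a metric.
  curl -sS -G https://api.anthropic.com/v1/organizations/analytics/connectors \
    -H 'anthropic-version: 2026-10-21' \
    -H "Authorization: Bearer $ANTHROPIC_API_KEY" \
    --data-urlencode "starting_date=$1" \
    --data-urlencode "ending_date=$2" \
    --data-urlencode 'order_by=distinct_user_count' \
    --data-urlencode 'limit=10'
}
```

For example, `top_connectors 2026-06-01 2026-07-01` covers all of June 2026, since `ending_date` is exclusive.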

### Response (200)

```json
{
  "data": [
    {
      "chat_metrics": {
        "distinct_conversation_connector_used_count": 0
      },
      "claude_code_metrics": {
        "distinct_session_connector_used_count": 0
      },
      "connector_display_name": "connector_display_name",
      "connector_name": "connector_name",
      "cowork_metrics": {
        "distinct_session_connector_used_count": 0
      },
      "distinct_user_count": 0,
      "individual_auth_distinct_user_count": 0,
      "managed_auth_distinct_user_count": 0,
      "office_metrics": {
        "excel": {
          "distinct_session_connector_used_count": 0
        },
        "outlook": {
          "distinct_session_connector_used_count": 0
        },
        "powerpoint": {
          "distinct_session_connector_used_count": 0
        },
        "word": {
          "distinct_session_connector_used_count": 0
        }
      },
      "read_call_count": 0,
      "unclassified_call_count": 0,
      "write_call_count": 0,
      "chat_cowork_unified_metrics": {
        "chat": {
          "distinct_conversation_connector_used_count": 0
        },
        "sessions": {
          "distinct_session_connector_used_count": 0
        }
      },
      "product": "product",
      "rbac_group_id": "rbac_group_id",
      "rbac_group_name": "rbac_group_name",
      "user_id": "user_id"
    }
  ],
  "next_page": "next_page"
}
```