---
title: Get Cost By Dimension
url: https://platform.claude.com/docs/en/api/beta/organization/analytics/cost/list
---

# Get Cost By Dimension

**GET** `/v1/organizations/analytics/cost`

Get cost in USD across a date range, broken out by dimension.

Returns one row per combination of the requested `group_by[]`
dimensions (and time bucket, when `time_bucket_width` is set) that has
cost in the range, ranked by spend or ordered by time bucket. Every
combination is returned across pages. With neither `group_by[]` nor
`time_bucket_width`, a single row aggregates the whole range. The report
includes all cost, whether or not it is attributable to a seat user.

Requires an API key with the `read:analytics` scope, or an Admin API key.

This endpoint is in beta and is not available to organizations with HIPAA
readiness enabled: their API requests return a 400 error. A parent
organization's report across its child organizations leaves out the child
organizations that have HIPAA readiness enabled. If the parent has child
organizations and all of them have HIPAA readiness enabled, the request
returns a 400 error.
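
As a minimal sketch of combining dimensions with time buckets, the function below requests one row per day, model, and product, oldest day first. The name `daily_cost_by_model` is hypothetical, the choice of dimensions is only an example, and the key is assumed to be in `ANTHROPIC_API_KEY`.

```bash
# Hypothetical helper: daily cost per model and product.
# $1 = starting_at (inclusive), $2 = ending_at (exclusive, required with buckets).
# Assumes ANTHROPIC_API_KEY holds a key allowed to read analytics.
daily_cost_by_model() {
    curl -G https://api.anthropic.com/v1/organizations/analytics/cost \
        -H 'anthropic-version: 2026-10-21' \
        -H 'anthropic-beta: analytics-usage-cost-2026-08-24' \
        -H "Authorization: Bearer $ANTHROPIC_API_KEY" \
        --data-urlencode "starting_at=$1" \
        --data-urlencode "ending_at=$2" \
        --data-urlencode 'group_by[]=model' \
        --data-urlencode 'group_by[]=product' \
        --data-urlencode 'time_bucket_width=1d' \
        --data-urlencode 'order_by=time' \
        --data-urlencode 'order=asc'
}
```

For example, `daily_cost_by_model 2026-09-01T00:00:00Z 2026-09-08T00:00:00Z` requests the first page for seven daily buckets. `--data-urlencode` percent-encodes each value, so the `+` in an offset such as `+02:00` is not read as a space.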

## Query parameters

- `starting_at: string`

  Start of range, inclusive, as an RFC 3339 timestamp with a time zone. Must be no earlier than 2026-01-01T00:00:00Z and, on the first page, must fall on a UTC day no more than 456 days before the current UTC day.

  format: date-time

- `"actor_ids[]": optional array of string`

  Filter to usage attributed to specific identities, by tagged ID: a `user_...`, `svac_...` (service account), or `apikey_...` ID. An `apikey_` entry matches only usage attributed to the key itself, not usage on that key attributed to a user or service account (use `api_key_ids[]` for every request a key authenticated). Federated identities have no tagged ID; select them with `actor_types[]`. Use `group_by[]=actor` to break out per-identity values.

  maxItems: 100

- `"actor_types[]": optional array of BetaAnalyticsActorType`

  Filter to usage attributed to specific kinds of identity. Use `group_by[]=actor_type` to break out per-kind values.

  maxItems: 100

  - `"api_actor"`

  - `"federated_actor"`

  - `"service_account_actor"`

  - `"user_actor"`

- `"agent_ids[]": optional array of string`

  Filter to usage incurred by sessions of specific Claude Managed Agents agents. Use `group_by[]=agent_id` to break out per-agent values.

  maxItems: 100

- `"api_key_ids[]": optional array of string`

  Filter to usage authenticated by specific API keys, by tagged API key ID (`apikey_...`), whichever identity the usage is attributed to. Include an empty entry (`api_key_ids[]=`) to also match usage that no API key authenticated. Use `group_by[]=api_key_id` to break out per-key values; usage without a key has a null `api_key_id`.

  maxItems: 100

- `"claude_project_ids[]": optional array of string`

  Filter to usage in specific claude.ai Projects, by Project ID (for example `claude_proj_...` or `chan_...`), matched exactly. Usage outside a Project never matches. Use `group_by[]=claude_project_id` to break out per-Project values.

  maxItems: 100

- `"claude_tag_categories[]": optional array of BetaAnalyticsClaudeTagCategory`

  Filter to Claude Tag (Claude in Slack) usage in specific spend categories. Usage with no category never matches. Use `group_by[]=claude_tag_category` to break out per-category values.

  maxItems: 100

  - `"dm"`

  - `"engaged"`

  - `"monitoring"`

  - `"proactive"`

  - `"scheduled"`

- `"claude_tag_user_ids[]": optional array of string`

  Filter to Claude Tag (Claude in Slack) usage attributed to specific Slack users, by Slack user ID (for example `U0123ABCDEF`), not claude.ai user ID. Usage that is not Claude Tag, and Claude Tag usage not attributed to a single user, never matches. Use `group_by[]=claude_tag_user_id` to break out per-user values.

  maxItems: 100

- `"context_windows[]": optional array of BetaAnalyticsContextWindow`

  Filter to specific context-window pricing tiers. Use `group_by[]=context_window` to break out per-tier values.

  maxItems: 100

  - `"0-200k"`

  - `"200k-1M"`

- `"deployment_ids[]": optional array of string`

  Filter to usage incurred by Claude Managed Agents sessions that specific deployments started. Use `group_by[]=deployment_id` to break out per-deployment values.

  maxItems: 100

- `ending_at: optional string`

  End of range, exclusive. Required when `time_bucket_width` is set; otherwise defaults to the earlier of now and `starting_at` plus 31 days. The range may span at most 31 days. With `claude_project_id` or a tag in `group_by[]`, the limit can be lower and `ending_at` can be required: see the `claude_project_id` row field and `group_by[]`.

  A `starting_at` or `ending_at` in the last second of a minute, such as 23:59:59, counts as the start of the next minute.

  format: date-time

- `"environment_ids[]": optional array of string`

  Filter to usage incurred by Claude Managed Agents sessions that ran in specific environments. Use `group_by[]=environment_id` to break out per-environment values.

  maxItems: 100

- `exclude_deleted_users: optional boolean`

  If true, omit rows whose `actor` is a `user_actor` with `deleted: true`. Requires `group_by[]=actor`. Rows for other actor types, and rows whose `actor` is null, are always kept. A page may contain fewer than `limit` rows; use `has_more` and `next_page` to paginate as usual.

  default: false

- `"group_by[]": optional array of BetaAnalyticsCostGroupBy or string`

  Dimensions to break cost out by (at most 5, not counting `cost_type` and `token_type`). Returns one row per combination of their values with cost in the range (and per time bucket, when `time_bucket_width` is set). Every combination is returned across pages rather than a capped top set. When omitted, a single row aggregates the whole range (or each time bucket, when `time_bucket_width` is set).

  `cost_type` and `token_type` do not count toward `limit`. `cost_type` returns one row per cost component: tokens, web search, code execution, and `session_usage` (Claude Managed Agents session time). `token_type` returns one row per token type, each with `cost_type: "tokens"`. Combining both returns the per-token-type rows plus the web-search, code-execution, and session-usage rows.

  Also accepts up to 5 claude.ai Project tags, as `tags.claude_project[<key>]` (for example `tags.claude_project[cost_code]`); these don't count toward the 5 dimensions. `tags.claude_apps[<key>]` tags work the same way, and the two kinds share the limit of 5. With `time_bucket_width` "1h" or "1m", `group_by[]` accepts only 1 tag.

  A `tags.claude_apps[<key>]` tag shows the chat or session's value for usage with no `claude_project_id`, and otherwise the Project's value. If the Project has no value for the key, the value is null. A value set on a chat or session while it's in that Project may or may not count.

  Grouping by a tag has the date-range limits given on the `claude_project_id` row field, and cannot be combined with `group_by[]=rbac_group_id` or the `rbac_group_ids[]` filter. For those date-range limits, one `tags.claude_apps[<key>]` key counts as grouping by Project. Combined with `claude_project_id`, it needs daily buckets or none. Combined with a Project tag or another `tags.claude_apps[<key>]` key, it counts as another dimension for those limits, though not toward the 5 dimensions.

  For a parent organization's API key, or where the organization can't use these tags, a request that groups by one returns a 400 error.

  maxItems: 100

  - `BetaAnalyticsCostGroupBy = "actor" or "actor_type" or "agent_id" or 20 more`

    - `"actor"`

    - `"actor_type"`

    - `"agent_id"`

    - `"api_key_id"`

    - `"claude_project_id"`

    - `"claude_tag_category"`

    - `"claude_tag_user_id"`

    - `"context_window"`

    - `"cost_type"`

    - `"deployment_id"`

    - `"environment_id"`

    - `"inference_geo"`

    - `"model"`

    - `"organization_id"`

    - `"product"`

    - `"rbac_group_id"`

    - `"service_tier"`

    - `"session_id"`

    - `"slack_channel_id"`

    - `"speed"`

    - `"token_type"`

    - `"user_profile_id"`

    - `"workspace_id"`

  - `string`

- `"inference_geos[]": optional array of BetaAnalyticsInferenceGeoFilter`

  Filter to specific inference regions. `not_available` matches rows where the region is unset. Use `group_by[]=inference_geo` to break out per-region values.

  maxItems: 100

  - `"global"`

  - `"not_available"`

  - `"us"`

- `limit: optional number`

  Number of rows per page (1-1000, default 20). The extra rows split out by `cost_type` or `token_type` (cost endpoint only) do not count toward this limit, so `data` can hold more than `limit` rows.

  default: 20, minimum: 1, maximum: 1000

- `"models[]": optional array of string`

  Models to include. Defaults to all models. Use `group_by[]=model` to break out per-model values.

  maxItems: 100

- `order: optional BetaAnalyticsUsageCostSortOrder`

  Sort direction of the `order_by` metric, or of the time buckets when `order_by` is `time` and `time_bucket_width` is set. Defaults to `desc`.

  - `"asc"`

  - `"desc"`

- `order_by: optional BetaAnalyticsCostOrderBy`

  Row order. A metric ranks rows by that metric in the `order` direction. `time` orders rows by time bucket in the `order` direction (newest first by default) and, within a bucket, by `amount`, highest first. `time` takes effect only with `time_bucket_width`; without it, `time` is the same as `amount`. Defaults to `amount`.

  - `"amount"`

  - `"list_amount"`

  - `"time"`

- `"organization_ids[]": optional array of string`

  Filter a parent organization's report to specific child organizations, by organization UUID or `org_` ID; an ID that is not one of its child organizations matches nothing. The report leaves out child organizations with HIPAA readiness enabled, and naming one returns a 400 error. Requires an API key created at the parent organization level. Use `group_by[]=organization_id` to break out per-organization values.

  maxItems: 100

- `page: optional string`

  Opaque cursor from a previous response's `next_page` field.

- `"products[]": optional array of BetaAnalyticsUsageCostProductFilter`

  Product surfaces to include. Defaults to all products.

  maxItems: 100

  - `"chat"`

  - `"chat_cowork_unified"`

  - `"claude_code"`

  - `"claude_console"`

  - `"claude_design"`

  - `"claude_in_chrome"`

  - `"claude_meetings"`

  - `"claude_tag"`

  - `"cowork"`

  - `"managed_agents_api"`

  - `"message_batches_api"`

  - `"messages_api"`

  - `"office_agent"`

  - `"science"`

- `"rbac_group_ids[]": optional array of string`

  Filter to usage attributed to specific RBAC groups. Accepts tagged RBAC group IDs (`rbac_group_...`) or bare group UUIDs. A row matches when the user belonged to any of the listed groups on the (UTC) day the usage occurred; usage with no group attribution never matches.

  maxItems: 100

- `"service_tiers[]": optional array of BetaAnalyticsServiceTier`

  Filter to specific service tiers. Use `group_by[]=service_tier` to break out per-tier values.

  maxItems: 100

  - `"batch"`

  - `"flex"`

  - `"flex_discount"`

  - `"priority"`

  - `"priority_on_demand"`

  - `"standard"`

- `"session_ids[]": optional array of string`

  Filter to usage incurred by specific Claude Managed Agents sessions, by tagged session ID (`sesn_...`). Use `group_by[]=session_id` to break out per-session values.

  maxItems: 100

- `"slack_channel_ids[]": optional array of string`

  Filter to usage originating from specific Slack channels. Use `group_by[]=slack_channel_id` to break out per-channel values.

  maxItems: 100

- `"speeds[]": optional array of BetaAnalyticsSpeed`

  Filter to fast or standard inference mode. Use `group_by[]=speed` to break out per-mode values.

  maxItems: 100

  - `"fast"`

  - `"standard"`

- `tags: optional object`

  Filters by tag value. `tags[claude_project][cost_code][]=CC4410` matches the tags of the claude.ai Project the usage ran in. `tags[claude_apps][cost_code][]=CC4410` matches the value that `tags.claude_apps[cost_code]` shows in `group_by[]`.

  Values for one key combine with OR, and different keys combine with AND. An empty value matches usage with no value for that key. A request may hold at most 20 values across all keys.

  A filter's keys and values are part of the URL, so they can appear in request logs. For a parent organization's API key, or where the organization can't use these tags, a request with this filter returns a 400 error.

  - `claude_apps: optional map[array of string]`

  - `claude_project: optional map[array of string]`

- `time_bucket_width: optional BetaAnalyticsTimeBucketWidth`

  Time-bucket granularity. When set, rows are returned per time bucket (one per bucket and dimension combination with usage), each row's `starting_at` and `ending_at` are that bucket's bounds, and each per-bucket row counts toward `limit`. Setting it makes `ending_at` required. With `time_bucket_width` "1m", the range may span at most 24 hours, or 6 hours when `group_by[]` has `claude_project_id` or a tag.

  When omitted, each row aggregates the requested range, with `starting_at` and `ending_at` each rounded down to the hour.

  - `"1d"`

  - `"1h"`

  - `"1m"`

- `"user_profile_ids[]": optional array of string`

  Filter to usage attributed to specific user profiles, by tagged user profile ID (`uprof_...`). Use `group_by[]=user_profile_id` to break out per-profile values.

  maxItems: 100

- `"workspace_ids[]": optional array of string`

  Filter to usage in specific workspaces, by tagged workspace ID (`wrkspc_...`). Use `group_by[]=workspace_id` to break out per-workspace values.

  maxItems: 100
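
The date-range limits on `ending_at`, `time_bucket_width`, and the `claude_project_id` row field can be collected into one client-side lookup. This is a rough sketch, not the server's validation logic: `max_range_hours` and the labels `plain`, `project_only`, `project_mixed`, and `none` are hypothetical, and it assumes the general 31-day limit applies wherever no lower limit is stated. It does not model parent organization keys or the special handling of `tags.claude_apps[<key>]`.

```bash
# Hypothetical helper: prints the longest allowed range in hours.
# $1 = grouping (hypothetical labels):
#   plain          no claude_project_id and no tag in group_by[]
#   project_only   only claude_project_id and/or Project tags
#                  (cost_type and token_type are ignored)
#   project_mixed  claude_project_id or a Project tag plus another dimension
# $2 = time_bucket_width, or "none" when it is omitted.
max_range_hours() {
    case "$1:$2" in
        plain:1m) echo 24 ;;
        plain:none | plain:1d | plain:1h) echo 744 ;;      # 31 days
        project_only:1m) echo 6 ;;
        project_only:1h) echo 72 ;;                        # 3 days
        project_only:none | project_only:1d) echo 744 ;;   # assumed: general limit
        project_mixed:none | project_mixed:1d) echo 72 ;;  # ending_at also required
        *)
            # Includes project_mixed with 1h or 1m, which is not allowed.
            echo "unsupported combination: $1 with $2" >&2
            return 1
            ;;
    esac
}
```

For example, `max_range_hours project_only 1h` prints `72`, so a longer hourly report per Project would need to be split into several requests.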

## Headers

- `"anthropic-version": optional string`

  The version of the Claude API you want to use.

  Read more about [versioning and our version history](https://platform.claude.com/docs/en/api/versioning?sdk=http).

- `"anthropic-beta": array of AnthropicBeta`

  This endpoint is in beta: requests must send `analytics-usage-cost-2026-08-24` in this header.

  - `string`

  - `"computer-use-2024-10-22"`

  - `"computer-use-2025-01-24"`

  - `"output-128k-2025-02-19"`

  - `"mcp-client-2025-04-04"`

  - `"mcp-client-2025-11-20"`

  - `"dev-full-thinking-2025-05-14"`

  - `"interleaved-thinking-2025-05-14"`

  - `"code-execution-2025-05-22"`

  - `"context-1m-2025-08-07"`

  - `"context-management-2025-06-27"`

  - `"model-context-window-exceeded-2025-08-26"`

  - `"fast-mode-2026-02-01"`

  - `"output-300k-2026-03-24"`

  - `"user-profiles-2026-03-24"`

  - `"user-profiles-2026-08-18"`

  - `"user-profiles-2026-09-04"`

  - `"advisor-tool-2026-03-01"`

  - `"managed-agents-2026-04-01"`

  - `"dreaming-2026-04-21"`

  - `"thinking-token-count-2026-05-13"`

  - `"server-side-fallback-2026-06-01"`

  - `"server-side-fallback-2026-07-01"`

  - `"fallback-credit-2026-06-01"`

  - `"fallback-credit-2026-07-01"`

  - `"agent-memory-2026-07-22"`

  - `"mid-conversation-tool-changes-2026-07-01"`

  - `"compact-2026-01-12"`

  - `"computer-use-2025-11-24"`

  - `"mcp-tunnels-2026-06-22"`

  - `"structured-outputs-2025-11-13"`

  - `"task-budgets-2026-03-13"`

  - `"thinking-display-updates-2026-08-18"`

  - `"mid-conversation-output-config-2026-07-01"`

  - `"thinking-binding-controls-2026-08-01"`

  - `"mid-conversation-system-clear-at-2026-08-21"`

  - `"compact-2026-09-04"`

  - `"inline-tools-2026-09-15"`

  - `"mcp-client-2026-09-15"`

  - `"ce-plugins-2026-09-01"`

  - `"spend-limit-reads-2026-09-26"`

  - `"telemetry-destinations-2026-08-11"`

  - `"webhooks-2026-10-07"`

  - `"admin-user-sign-out-2026-10-08"`

  - `"message-threads-2026-08-12"`

  - `"analytics-usage-cost-2026-08-24"`

  - `"experimental-claude-tag-2026-10-21"`

  - `"admin-ip-allowlist-2026-10-22"`

  - `"ce-claude-code-managed-settings-2026-10-06"`

  - `"ce-connectors-2026-09-16"`

  - `"ce-project-tags-2026-10-09"`

  - `"efs-2026-10-01"`

  - `"google-managed-data-controls-2026-09-01"`

  - `"mcp-client-2026-11-21"`

  - `"platform-efs-attestation-2026-11-05"`

  - `"resumption-2026-10-08"`

  - `"thinking-display-titles-2026-12-01"`

  - `"user-profiles-billing-2026-10-01"`

## Returns

- `data: array of BetaAnalyticsCostItem`

  Rows for this page, in the order set by `order_by` and `order`: one per combination of the `group_by[]` dimensions (and per time bucket, when `time_bucket_width` is set) with usage or cost in the range, or a single row when neither is set. Rows split out by `cost_type` or `token_type` (cost endpoint only) stay adjacent and are ranked as one unit.

  - `cost: BetaAnalyticsCostMetrics`

    Cost for this row.

    - `amount: string`

      Amount (post-discount, pre-credit) in fractional cents (minor units). For example, `"41280.000000"` is $412.80.

    - `currency: string`

      Currency code for the cost amount. Currently always `"USD"`.

      default: USD

    - `list_amount: string`

      List-price amount (pre-discount) in fractional cents.

    - `requests: number or null`

      Number of API requests in this row's scope. Null when `group_by[]` includes `cost_type` or `token_type`, because the count has no per-component attribution; read it from a response that is not grouped by them. For sandbox and code-execution events, this counts execution spans rather than HTTP requests (these rows have `product: null`).

  - `ending_at: string`

    End of the period this row covers (exclusive), as an RFC 3339 UTC timestamp: the end of the row's time bucket when a time-bucket width is set; otherwise the requested `ending_at` (or, when omitted, the earlier of now and `starting_at` plus 31 days) rounded down to the hour, because without a time bucket the report covers whole hours.

    format: date-time

  - `group: BetaAnalyticsCostGroup`

    The dimension values this row's cost is broken out by.

    - `actor: BetaAnalyticsActor or null`

      The identity the usage is attributed to: the user if one is attributed, else the service account, else the federated (cloud-platform) identity, else the API key. Populated only when `actor` is in `group_by[]`; null for usage with no attributable identity, and for users' and federated identities' usage when the reader is a member who can see only some workspaces. Identities the server cannot render are also null, and each distinct one gets its own row.

      - `BetaAnalyticsReportUserActor object`

        - `type: "user_actor"`

          Actor type. Always `"user_actor"`.

        - `deleted: boolean`

          True when the account has been deleted, or when the user is no longer a member of the organization or its associated organizations (for example, their membership was removed or they were deprovisioned via your identity provider). `email_address` and `name` follow the rules described on those fields. The `user_id` is still populated for reconciliation.

        - `email_address: string or null`

          The user's current email address, including for most users who are no longer members of the organization. Null when the account has been deleted and for system-minted service accounts. Can also be withheld (null) for a user who is no longer a member.

        - `name: string or null`

          The user's current full name. `"Deleted User"` when the account has been deleted, or when the user is no longer a member and the organization hides removed users' names. Otherwise null when the user has not set one, or when `email_address` is withheld.

        - `user_id: string`

          Tagged user ID.

      - `BetaAnalyticsServiceAccountActor object`

        - `type: "service_account_actor"`

        - `service_account_id: string`

          Tagged service account ID.

      - `BetaAnalyticsFederatedActor object`

        - `type: "federated_actor"`

        - `provider: BetaAnalyticsFederatedActorProvider`

          The trusted provider that asserted the caller's identity.

          - `BetaAnalyticsFederatedActorAWSProvider object`

            - `type: "aws"`

            - `account_id: string`

              The AWS account the organization is bound to.

            - `signed_principal: string`

              The AWS-signed ARN of the IAM principal that made the requests.

          - `BetaAnalyticsFederatedActorAzureProvider object`

            - `type: "azure"`

            - `subscription_id: string`

              The Azure subscription the organization is bound to.

          - `BetaAnalyticsFederatedActorGCPProvider object`

            - `type: "gcp"`

            - `project_number: string`

              The Google Cloud project the organization is bound to.

          - `BetaAnalyticsFederatedActorOIDCProvider object`

            - `type: "oidc"`

            - `issuer: string or null`

              The federation issuer's URL.

        - `subject: string or null`

          The provider's identifier for the caller: on `aws`, the IAM principal ARN (one role is one actor across its sessions); on `gcp`, the caller's IAM principal identifier as Google Cloud reports it, such as `serviceAccount:<email>`, `user:<email>`, or a `principal://...` URI.

      - `BetaAnalyticsAPIActor object`

        - `type: "api_actor"`

        - `api_key_id: string`

          Tagged API key ID.

    - `actor_type: BetaAnalyticsActorType or null`

      Kind of identity the usage is attributed to; matches `actor.type` when `actor` is set. Populated only when `actor_type` is in `group_by[]`.

      - `"api_actor"`

      - `"federated_actor"`

      - `"service_account_actor"`

      - `"user_actor"`

    - `agent_id: string or null`

      Claude Managed Agents agent whose session incurred the usage. Populated only when `agent_id` is in `group_by[]`; null for usage outside a managed session.

    - `api_key_id: string or null`

      API key that authenticated the requests, as a tagged API key ID, whichever identity `actor` resolves to. Populated only when `api_key_id` is in `group_by[]`; null for usage not authenticated by an API key.

    - `claude_project_id: string or null`

      claude.ai Project the usage ran in, as its Project ID (for example `claude_proj_...` or `chan_...`), never the Project name. Claude Enterprise organizations only: where the organization can't use this dimension, a request that groups or filters by it returns a 400 error.

      Null unless `claude_project_id` is in `group_by[]`; also null for usage outside a Project, for products that do not record a Project, for most usage from before Project IDs were captured, and for some usage that had no Project assigned when it ran.

      Grouping by it cannot be combined with `group_by[]=rbac_group_id` or the `rbac_group_ids[]` filter.

      When grouping only by it, only by Project tags, or by both (on `/cost`, `cost_type` and `token_type` don't count as other dimensions), the date range may span at most 3 days with `time_bucket_width` "1h" and at most 6 hours with "1m". A parent organization's API key can group by it only with daily buckets or none, and can't group by a Project tag.

      Grouping by it or a Project tag together with any other dimension needs daily buckets or none, an `ending_at`, and a date range of at most 3 days. A parent organization's API key can't group that way.

    - `claude_tag_category: BetaAnalyticsClaudeTagCategory or null`

      Claude Tag (Claude in Slack) spend category: `engaged` (a person addressed Claude in a channel or thread), `proactive` (Claude responded without being addressed), `scheduled` (a scheduled routine ran), `monitoring` (Claude watching a channel it was asked to monitor), or `dm` (direct messages with Claude). Populated only when `claude_tag_category` is in `group_by[]`; null for usage that is not Claude Tag. New categories may be added over time.

      - `"dm"`

      - `"engaged"`

      - `"monitoring"`

      - `"proactive"`

      - `"scheduled"`

    - `claude_tag_user_id: string or null`

      Slack user ID (for example `U0123ABCDEF`) of the member the Claude Tag (Claude in Slack) usage is attributed to, not a claude.ai user ID. Populated only when `claude_tag_user_id` is in `group_by[]`; null for usage that is not Claude Tag and for Claude Tag usage that is not attributed to a single user (for example `monitoring`, and `proactive` usage Claude initiated), so per-user rows can sum to less than the Claude Tag total. Cannot be combined with `group_by[]=rbac_group_id` or the `rbac_group_ids[]` filter.

    - `context_window: BetaAnalyticsContextWindow or null`

      Context-window pricing tier of the usage or cost. Null unless `context_window` is in `group_by[]`; it can also be null on grouped rows with no context-window tier, such as code execution.

      - `"0-200k"`

      - `"200k-1M"`

    - `cost_type: BetaAnalyticsGroupedCostType or null`

      Cost component breakdown; null when returning the combined total.

      - `"code_execution"`

      - `"session_usage"`

      - `"tokens"`

      - `"web_search"`

    - `deployment_id: string or null`

      Deployment that started the Claude Managed Agents session. Populated only when `deployment_id` is in `group_by[]`; null for usage outside a managed session and for sessions no deployment started.

    - `environment_id: string or null`

      Claude Managed Agents environment the session ran in. Populated only when `environment_id` is in `group_by[]`; null for usage outside a managed session.

    - `inference_geo: BetaAnalyticsUsageCostInferenceGeo or null`

      Inference region of the usage or cost. Null unless `inference_geo` is in `group_by[]`; it can also be null on grouped rows where the region is not set (the rows that `inference_geos[]=not_available` matches).

      - `"global"`

      - `"us"`

    - `model: string or null`

      Model that produced the usage or cost, as a model name in the form the `models[]` filter accepts (for example, `claude-opus-5-5`). Null unless `model` is in `group_by[]`; it can also be null on grouped rows whose usage or cost is not attributed to a specific model, such as code execution or some flat fees.

    - `organization_id: string or null`

      UUID of the child organization the usage belongs to, on a parent organization's report across its children. Null unless `organization_id` is in `group_by[]`.

    - `product: string or null`

      Product surface that produced the usage or cost. Null unless `product` is in `group_by[]`; it can also be null on grouped rows whose usage cannot be attributed to a known surface. Values include `chat`, `claude_code`, `cowork`, `office_agent`, `claude_in_chrome`, `claude_design`, `claude_tag`, `chat_cowork_unified`, `claude_meetings`, and `science`.

      `claude_tag` is Claude Tag, the Claude product in Slack.

      `chat_cowork_unified` is Chat and Cowork unified, Cowork's features inside claude.ai chat: chat and Cowork usage by a member who has it turned on is reported under this value instead of `chat` or `cowork`. It is accepted as a filter only where Chat and Cowork unified is available.

      `claude_meetings` is work that Claude Meetings runs for the organization rather than for a user account. Some of that work is reported under `claude_code` instead, including work from before the organization's reports began to show `claude_meetings`. Other Claude Meetings usage, such as Claude using a member's connectors in a meeting, is reported as a member's own usage and not under `claude_meetings`.

      `science` is Claude Science. Use of the Claude Science plugin in chat and Cowork can be reported under `chat`, `cowork`, or `chat_cowork_unified` instead.

      `cc_security_autopatch` is work that Claude Security runs for the organization. Some unattributed usage is reported as `other`.

    - `rbac_group_id: string or null`

      RBAC group (team) the usage is attributed to, as a public tagged ID (`rbac_group_...`). The activity resources use the same form for this key, so a team has one ID across resources, and the value can be passed back as an `rbac_group_ids[]` filter value. Populated only when `rbac_group_id` is in `group_by[]`.

      Attribution follows any-membership semantics: a user in several groups contributes their full usage to each of those groups' rows, so the named-group rows overlap and their sum can exceed the organization total. A null value is the single unassigned row: users in no group on that (UTC) day. For the true organization total, run the same query without `group_by[]`.

    - `service_tier: BetaAnalyticsServiceTier or null`

      Service tier the usage was served at. Populated only when `service_tier` is in `group_by[]`; null for usage with no service tier (for example, code execution).

      - `"batch"`

      - `"flex"`

      - `"flex_discount"`

      - `"priority"`

      - `"priority_on_demand"`

      - `"standard"`

    - `session_id: string or null`

      Claude Managed Agents session that incurred the usage. Populated only when `session_id` is in `group_by[]`; null for usage outside a managed session.

    - `slack_channel_id: string or null`

      Slack channel the usage originated from. Populated only when `slack_channel_id` is in `group_by[]`; null for usage outside Slack, for some Claude Tag usage that has no channel recorded, and for usage recorded before channel attribution was enabled.

    - `speed: BetaAnalyticsSpeed or null`

      Inference speed mode of the usage or cost: `fast` or `standard`. Null unless `speed` is in `group_by[]`.

      - `"fast"`

      - `"standard"`

    - `tags: map[map[string]] or null`

      The row's value for each tag in `group_by[]`, under its namespace, as in `{"claude_project": {"cost_code": "CC4410"}}`. A value is null for usage with no value for that key. Keys match ignoring case, so a row's key can differ in case from the key you sent. Under `claude_apps`, a value that isn't one of the key's values shows as `anthropic:unknown:<id>`, where `<id>` is the value's ID, or as `anthropic:unknown` if it has no ID. You can filter on these labels. Null unless a tag is in `group_by[]`.

    - `token_type: BetaAnalyticsTokenType or null`

      Token type when `cost_type` is `tokens`; null otherwise.

      - `"cache_creation.ephemeral_1h_input_tokens"`

      - `"cache_creation.ephemeral_5m_input_tokens"`

      - `"cache_read_input_tokens"`

      - `"output_tokens"`

      - `"uncached_input_tokens"`

    - `user_profile_id: string or null`

      User profile the usage was attributed to, as a tagged `uprof_` ID. Populated only when `user_profile_id` is in `group_by[]`; null for usage that named no profile.

    - `workspace_id: string or null`

      Workspace the usage occurred in, as a tagged workspace ID, including a Claude Platform organization's default workspace. Populated only when `workspace_id` is in `group_by[]`; null for usage in a Claude Enterprise organization's default workspace, which is its only workspace.

  - `starting_at: string`

    Start of the period this row covers (inclusive), as an RFC 3339 UTC timestamp: the start of the row's time bucket when a time-bucket width is set, otherwise the requested `starting_at` rounded down to the hour.

    format: date-time

- `data_refreshed_at: string or null`

  RFC 3339 timestamp of the export this response was served from. Null when no export yet covers any part of the requested range, in which case `data` is empty. Data beyond this watermark is incomplete; for stable results, set `ending_at` to this value or earlier. Data is typically refreshed every 4 hours. Values can be revised as late events arrive and reconciliation runs, until about 7 days after the end of the calendar month the usage falls in; for example, values for October 1 can change until about November 7.

  format: date-time

- `has_more: boolean`

  Whether another page is available. When true, pass `next_page` as the `page` parameter to fetch it.

- `next_page: string or null`

  Opaque cursor for the next page, or null when `has_more` is false. Pass it as the `page` parameter, keeping the other parameters unchanged. A cursor can expire after the underlying data refreshes; the request then returns HTTP 410 and pagination must restart from the first page.
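
The paging rules for `has_more` and `next_page` can be sketched as a loop that keeps the other parameters fixed and starts over on HTTP 410. `fetch_all_cost_rows` is a hypothetical name, the cap of 3 restarts and the `model` grouping are arbitrary choices, and the sketch assumes `jq` is installed and the key is in `ANTHROPIC_API_KEY`.

```bash
# Hypothetical helper: prints every row of the report, one JSON object per line.
# $1 = starting_at, $2 = ending_at. Assumes jq and ANTHROPIC_API_KEY.
fetch_all_cost_rows() {
    local start="$1" end="$2" page='' restarts=0 code body rows
    body=$(mktemp)
    rows=$(mktemp)
    while :; do
        # Rebuild the same parameters each time; only the cursor changes.
        set -- --data-urlencode "starting_at=$start" \
            --data-urlencode "ending_at=$end" \
            --data-urlencode 'group_by[]=model' \
            --data-urlencode 'limit=1000'
        if [ -n "$page" ]; then
            set -- "$@" --data-urlencode "page=$page"
        fi

        # Write the body to a file and capture only the HTTP status code.
        code=$(curl -sS -G https://api.anthropic.com/v1/organizations/analytics/cost \
            -H 'anthropic-version: 2026-10-21' \
            -H 'anthropic-beta: analytics-usage-cost-2026-08-24' \
            -H "Authorization: Bearer $ANTHROPIC_API_KEY" \
            -o "$body" -w '%{http_code}' "$@")

        case "$code" in
            200)
                jq -c '.data[]' "$body" >> "$rows"
                [ "$(jq -r '.has_more' "$body")" = true ] || break
                page=$(jq -r '.next_page' "$body")
                ;;
            410)
                # Cursor expired: drop partial rows and restart from page one.
                restarts=$((restarts + 1))
                if [ "$restarts" -gt 3 ]; then  # arbitrary cap (assumption)
                    echo 'cursor expired too many times' >&2
                    rm -f "$body" "$rows"
                    return 1
                fi
                : > "$rows"
                page=''
                ;;
            *)
                cat "$body" >&2
                rm -f "$body" "$rows"
                return 1
                ;;
        esac
    done
    cat "$rows"
    rm -f "$body" "$rows"
}
```

Rows are buffered and printed only after the last page, so a restart never mixes rows from two exports. The loop stops on `has_more` rather than on a short page, because a page can hold fewer or more than `limit` rows.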

## Errors

Any method can also return the general [HTTP errors](https://platform.claude.com/docs/en/api/errors?sdk=http).

Each code below is the value of `error.details.error_code` in the response body.

- `cmek_key_disabled` (HTTP status 400)

  The workspace's customer-managed encryption key is disabled or revoked. Re-enable the key, then retry.
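
A minimal sketch of branching on `error.details.error_code`, assuming `jq` is installed and the error body arrives on standard input. Both function names and the message strings are hypothetical.

```bash
# Hypothetical helper: reads an error body on stdin and prints its error_code,
# or nothing when the field is missing. Assumes jq.
error_code_of() {
    jq -r '.error.details.error_code // empty'
}

# Hypothetical helper: maps an error_code ($1) to a short hint.
describe_error_code() {
    case "$1" in
        cmek_key_disabled) echo 'Re-enable the encryption key, then retry.' ;;
        '') echo 'No error_code; check the HTTP status.' ;;
        *) echo "Unrecognized error_code: $1" ;;
    esac
}
```

With a saved error body in a hypothetical `error.json`, call it as `describe_error_code "$(error_code_of < error.json)"`.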

## Example

```bash
curl -G https://api.anthropic.com/v1/organizations/analytics/cost \
    -H 'anthropic-version: 2026-10-21' \
    -H 'anthropic-beta: analytics-usage-cost-2026-08-24' \
    -H "Authorization: Bearer $ANTHROPIC_API_KEY" \
    -d 'starting_at=2026-09-01T00:00:00Z'
```

### Response (200)

```json
{
  "data": [
    {
      "cost": {
        "amount": "41280.000000",
        "currency": "USD",
        "list_amount": "51600.000000",
        "requests": 128
      },
      "ending_at": "2026-10-01T00:00:00Z",
      "group": {
        "actor": {
          "deleted": false,
          "email_address": "user@example.com",
          "name": "Jane Doe",
          "type": "user_actor",
          "user_id": "user_01WxYzAbCdEfGhJkMnPqRsTu"
        },
        "actor_type": "user_actor",
        "agent_id": "agent_01VHd3EAGJ6PLkP9LM7DDu3f",
        "api_key_id": "apikey_01BcDeFgHjKmNpQrStUvWxYz",
        "claude_project_id": "claude_proj_01Nm7PqRsTuVwXyZaBcDeFgH",
        "claude_tag_category": "dm",
        "claude_tag_user_id": "U0123ABCDEF",
        "context_window": "0-200k",
        "cost_type": "tokens",
        "deployment_id": "depl_01JFC6ihzZHtAuyHsaENdJhY",
        "environment_id": "env_017oTjuGedHtjhJauVC5xGJD",
        "inference_geo": "global",
        "model": "claude-opus-5-5",
        "organization_id": "12345678-1234-5678-1234-567812345678",
        "product": "chat",
        "rbac_group_id": "rbac_group_012rppKaSVsmTo6NqRDXQXNF",
        "service_tier": "standard",
        "session_id": "sesn_0187kPDyNCwibNNvfaPEApCJ",
        "slack_channel_id": "C0123ABCDEF",
        "speed": "fast",
        "tags": {
          "foo": {
            "foo": "string"
          }
        },
        "token_type": "cache_creation.ephemeral_1h_input_tokens",
        "user_profile_id": "uprof_01M33NeYUQK2WV9PpYcsPHLi",
        "workspace_id": "wrkspc_01AbCdEfGhJkLmNpQrStUvWx"
      },
      "starting_at": "2026-09-01T00:00:00Z"
    }
  ],
  "data_refreshed_at": "2026-10-01T04:02:11Z",
  "has_more": true,
  "next_page": "next_page"
}
```
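
`amount` and `list_amount` are strings in fractional cents, so they need dividing by 100 before being shown as dollars. The sketch below converts the values from this response; `cents_to_usd` and `discount_pct` are hypothetical names, and the discount formula is an assumption based on `amount` being post-discount and `list_amount` pre-discount.

```bash
# Hypothetical helper: fractional cents ($1) to dollars, rounded for display.
cents_to_usd() {
    LC_ALL=C awk -v c="$1" 'BEGIN { printf "%.2f\n", c / 100 }'
}

# Hypothetical helper: discount as a percentage of list price.
# $1 = amount, $2 = list_amount. Assumed formula: (list - amount) / list.
discount_pct() {
    LC_ALL=C awk -v a="$1" -v l="$2" \
        'BEGIN { printf "%.1f\n", (l == 0 ? 0 : 100 * (l - a) / l) }'
}

cents_to_usd 41280.000000               # 412.80
cents_to_usd 51600.000000               # 516.00
discount_pct 41280.000000 51600.000000  # 20.0
```

`awk` uses floating point, which is fine for display. For reconciliation, summing the unrounded strings with a decimal type and rounding once at the end avoids accumulated rounding error.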

## Example (Claude Platform on AWS)

```bash
curl -G "https://aws-external-anthropic.$AWS_REGION.api.aws/v1/organizations/analytics/cost" \
    -H 'anthropic-version: 2026-10-21' \
    -H 'anthropic-beta: analytics-usage-cost-2026-08-24' \
    --aws-sigv4 "aws:amz:$AWS_REGION:aws-external-anthropic" \
    --user "$AWS_ACCESS_KEY_ID:$AWS_SECRET_ACCESS_KEY" \
    -H "x-amz-security-token: $AWS_SESSION_TOKEN" \
    -H "anthropic-workspace-id: $ANTHROPIC_AWS_WORKSPACE_ID" \
    -d 'starting_at=2026-09-01T00:00:00Z'
```

## Example (Google Cloud, Anthropic managed)

```bash
curl -G "https://claude.googleapis.com/v1/projects/$ANTHROPIC_GOOGLE_CLOUD_PROJECT/locations/global/claudeOrganization/invoke/v1/organizations/analytics/cost" \
    -H 'anthropic-version: 2026-10-21' \
    -H 'anthropic-beta: analytics-usage-cost-2026-08-24' \
    -H "Authorization: Bearer $(gcloud auth application-default print-access-token)" \
    -d 'starting_at=2026-09-01T00:00:00Z'
```
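
## Example (Project tags)

Tags use one spelling in `group_by[]` and another in the `tags` filter. This sketch shows both in one request: cost per component for one tag value, plus usage with no value for that key. `cost_by_project_tag` is a hypothetical name. It assumes the organization can use Project tags, the key in `ANTHROPIC_API_KEY` is not a parent organization's key, and the tag key needs no URL encoding.

```bash
# Hypothetical helper.
# $1 = tag key, $2 = tag value, $3 = starting_at, $4 = ending_at.
# Assumes the tag key is URL-safe: curl encodes only the part after "=".
# The two filter entries share a key, so they combine with OR; the empty
# entry matches usage with no value for that key.
cost_by_project_tag() {
    local key="$1" value="$2" start="$3" end="$4"
    curl -G https://api.anthropic.com/v1/organizations/analytics/cost \
        -H 'anthropic-version: 2026-10-21' \
        -H 'anthropic-beta: analytics-usage-cost-2026-08-24' \
        -H "Authorization: Bearer $ANTHROPIC_API_KEY" \
        --data-urlencode "starting_at=$start" \
        --data-urlencode "ending_at=$end" \
        --data-urlencode "group_by[]=tags.claude_project[${key}]" \
        --data-urlencode 'group_by[]=cost_type' \
        --data-urlencode "tags[claude_project][${key}][]=$value" \
        -d "tags[claude_project][${key}][]="
}
```

For example: `cost_by_project_tag cost_code CC4410 2026-09-01T00:00:00Z 2026-10-01T00:00:00Z`. Because `cost_type` does not count as another dimension for the Project date-range limits, adding it should not trigger the 3-day limit.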