---
title: Get Cost Over Time
url: https://platform.claude.com/docs/en/api/beta/organization/analytics/cost_report/list
---

# Get Cost Over Time

**GET** `/v1/organizations/analytics/cost_report`

[Legacy] Get cost in USD over time across a date range.

Returns cost bucketed by minute, hour, or day, optionally broken down by one or more `group_by[]` dimensions, such as model or cost type. Available to organizations on a Claude Enterprise plan. Requires an API key with the `read:analytics` scope.

This endpoint is one of the legacy Claude Enterprise usage and cost reports. For new integrations, use [`GET /v1/organizations/analytics/cost`](https://platform.claude.com/docs/en/api/beta/organization/analytics/cost/list?sdk=http) in the Usage and Cost Analytics API instead. To move an existing integration, see [Migrate from the Claude Enterprise usage and cost reports](https://platform.claude.com/docs/en/manage-claude/usage-cost-analytics-api?sdk=http#migrate-from-enterprise-analytics-reports).

## Query parameters

- `starting_at: string`

  Start of range, inclusive, as an RFC 3339 timestamp with a time zone. Must be no earlier than 2026-01-01T00:00:00Z and, on the first page, must fall on a UTC day no more than 456 days before the current UTC day.

  format: date-time

- `bucket_width: optional "1d" or "1h" or "1m"`

  Time bucket granularity.

  default: 1d

  - `"1d"`

  - `"1h"`

  - `"1m"`

- `"claude_tag_categories[]": optional array of BetaAnalyticsClaudeTagCategory`

  Filter to Claude Tag (Claude in Slack) usage in specific spend categories. Usage with no category never matches. Use `group_by[]=claude_tag_category` to break out per-category values.

  maxItems: 100

  - `"dm"`

  - `"engaged"`

  - `"monitoring"`

  - `"proactive"`

  - `"scheduled"`

- `"claude_tag_user_ids[]": optional array of string`

  Filter to Claude Tag (Claude in Slack) usage attributed to specific Slack users, by Slack user ID (for example `U0123ABCDEF`), not claude.ai user ID. Usage outside Claude Tag never matches, nor does Claude Tag usage that is not attributed to a single user. Use `group_by[]=claude_tag_user_id` to break out per-user values.

  maxItems: 100

- `"context_windows[]": optional array of BetaAnalyticsContextWindow`

  Filter to specific context-window pricing tiers. Use `group_by[]=context_window` to break out per-tier values.

  maxItems: 100

  - `"0-200k"`

  - `"200k-1M"`

- `ending_at: optional string`

  End of range, exclusive. When omitted, defaults to the earlier of now and `starting_at` + 31 days. The range may span at most 31 days. A `starting_at` or `ending_at` in the last second of a minute, such as 23:59:59, counts as the start of the next minute.

  format: date-time

- `"group_by[]": optional array of "claude_tag_category" or "claude_tag_user_id" or "context_window" or 8 more`

  Dimensions by which to break out each time bucket. Defaults to no grouping (one total per bucket). Each bucket reports at most its top 100 groups. A group beyond that cap has no row in that bucket and there is no remainder row, so grouped buckets are not exhaustive when a dimension has more than 100 distinct values.

  maxItems: 100

  - `"claude_tag_category"`

  - `"claude_tag_user_id"`

  - `"context_window"`

  - `"cost_type"`

  - `"inference_geo"`

  - `"model"`

  - `"product"`

  - `"rbac_group_id"`

  - `"slack_channel_id"`

  - `"speed"`

  - `"token_type"`

- `"inference_geos[]": optional array of BetaAnalyticsInferenceGeoFilter`

  Filter to specific inference regions. `not_available` matches rows where the region is unset. Use `group_by[]=inference_geo` to break out per-region values.

  maxItems: 100

  - `"global"`

  - `"not_available"`

  - `"us"`

- `limit: optional number`

  Maximum number of time buckets per page. Defaults and caps vary by `bucket_width` (`1d`: default 7, max 31; `1h`: default 24, max 168; `1m`: default 60, max 256).

  minimum: 1

- `"models[]": optional array of string`

  Models to include. Defaults to all models. Use `group_by[]=model` to break out per-model values.

  maxItems: 100

- `page: optional string`

  Opaque cursor from a previous response's `next_page` field.

- `"products[]": optional array of BetaAnalyticsProductFilter`

  Product surfaces to include. Defaults to all products. Use `group_by[]=product` to break out per-product values.

  maxItems: 100

  - `"chat"`

  - `"chat_cowork_unified"`

  - `"claude-tag"`

  - `"claude_code"`

  - `"claude_design"`

  - `"claude_in_chrome"`

  - `"claude_meetings"`

  - `"cowork"`

  - `"office_agent"`

  - `"science"`

- `"rbac_group_ids[]": optional array of string`

  Filter to usage attributed to specific RBAC groups. Accepts tagged RBAC group IDs (`rbac_group_...`) or bare group UUIDs. A row matches when the user belonged to any of the listed groups on the (UTC) day the usage occurred; usage with no group attribution never matches.

  maxItems: 100

- `"slack_channel_ids[]": optional array of string`

  Filter to usage originating from specific Slack channels. Use `group_by[]=slack_channel_id` to break out per-channel values.

  maxItems: 100

- `"speeds[]": optional array of "fast" or "standard"`

  Filter to fast or standard inference mode. Use `group_by[]=speed` to break out per-mode values.

  maxItems: 100

  - `"fast"`

  - `"standard"`

- `"user_ids[]": optional array of string`

  Filter to specific users by tagged user ID.

  maxItems: 100
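
Because a single request may span at most 31 days, a longer period has to be split into several `starting_at` / `ending_at` pairs. The following is a minimal sketch of that split, assuming GNU `date` (the `-d` flag behaves differently in BSD and macOS `date`). `split_range` is a hypothetical helper name, not part of the API.

```bash
# Hypothetical helper: print consecutive "starting_at ending_at" pairs,
# each spanning at most 31 days. Assumes GNU date.
split_range() {
  local start end next
  local step=$((31 * 24 * 60 * 60))   # 31 days in seconds
  start=$(date -u -d "$1" +%s)
  end=$(date -u -d "$2" +%s)
  while [ "$start" -lt "$end" ]; do
    next=$((start + step))
    # Clamp the final window to the requested end.
    if [ "$next" -gt "$end" ]; then next=$end; fi
    printf '%s %s\n' \
      "$(date -u -d "@$start" +%Y-%m-%dT%H:%M:%SZ)" \
      "$(date -u -d "@$next" +%Y-%m-%dT%H:%M:%SZ)"
    start=$next
  done
}

split_range 2026-07-01T00:00:00Z 2026-09-15T00:00:00Z
# 2026-07-01T00:00:00Z 2026-08-01T00:00:00Z
# 2026-08-01T00:00:00Z 2026-09-01T00:00:00Z
# 2026-09-01T00:00:00Z 2026-09-15T00:00:00Z
```

Since `starting_at` is inclusive and `ending_at` is exclusive, reusing one window's end as the next window's start leaves no gap and no overlap. A full 31-day window fits on one page with `bucket_width=1d` and `limit=31`; with `1h` it holds 744 buckets, or five pages at the cap of 168.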

## Headers

- `"anthropic-version": optional string`

  The version of the Claude API you want to use.

  Read more about [versioning and our version history](https://platform.claude.com/docs/en/api/versioning?sdk=http).

## Returns

- `data: array of BetaAnalyticsCostReportTimeBucket`

  Time buckets for this page, oldest first: one per `bucket_width` interval, including intervals with no data (their `results` list is empty). A page holds at most `limit` buckets.

  - `ending_at: string`

    End of the time bucket (exclusive) in RFC 3339 format.

    format: date-time

  - `results: array of BetaAnalyticsCostBucketedResult`

    Rows for this time bucket. Empty when the bucket has no data; otherwise a single combined row when `group_by[]` is omitted, or one row per group (subject to the per-bucket group cap described on the `group_by[]` parameter).

    - `amount: string`

      Amount (post-discount, pre-credit) in fractional cents. Divide by 100 to get USD.

    - `claude_tag_category: BetaAnalyticsClaudeTagCategory or null`

      Claude Tag (Claude in Slack) spend category: `engaged` (a person addressed Claude in a channel or thread), `proactive` (Claude responded without being addressed), `scheduled` (a scheduled routine ran), `monitoring` (Claude watched a channel it was asked to monitor), or `dm` (direct messages with Claude). Populated only when `claude_tag_category` is in `group_by[]`; null for usage that is not Claude Tag. New categories may be added over time.

      - `"dm"`

      - `"engaged"`

      - `"monitoring"`

      - `"proactive"`

      - `"scheduled"`

    - `claude_tag_user_id: string or null`

      Slack user ID (for example `U0123ABCDEF`), not a claude.ai user ID, of the member the Claude Tag (Claude in Slack) usage is attributed to. Populated only when `claude_tag_user_id` is in `group_by[]`. Null for usage that is not Claude Tag and for Claude Tag usage that is not attributed to a single user (for example `monitoring` usage, and `proactive` usage Claude initiated), so per-user rows can sum to less than the Claude Tag total. Cannot be combined with `group_by[]=rbac_group_id` or the `rbac_group_ids[]` filter.

    - `context_window: BetaAnalyticsContextWindow or null`

      Context-window pricing tier of the usage or cost. Null unless `context_window` is in `group_by[]`; it can also be null on grouped rows with no context-window tier, such as code execution.

      - `"0-200k"`

      - `"200k-1M"`

    - `cost_type: BetaAnalyticsCostType or null`

      Cost component when `cost_type` is in `group_by[]`; null otherwise, in which case `amount` is the combined total.

      - `"code_execution"`

      - `"tokens"`

      - `"web_search"`

    - `currency: string`

      Currency code for the cost amount. Currently always `"USD"`.

      default: USD

    - `inference_geo: "global" or "us" or null`

      Inference region of the usage or cost. Null unless `inference_geo` is in `group_by[]`; it can also be null on grouped rows where the region is not set (the rows that `inference_geos[]=not_available` matches).

      - `"global"`

      - `"us"`

    - `list_amount: string`

      List-price amount (pre-discount) in fractional cents.

    - `model: string or null`

      Model that produced the usage or cost, as a model name in the form the `models[]` filter accepts (for example, `claude-opus-5-5`). Null unless `model` is in `group_by[]`; it can also be null on grouped rows whose usage or cost is not attributed to a specific model, such as code execution or some flat fees.

    - `product: string or null`

      Product surface that produced the usage or cost. Null unless product is in `group_by[]`; it can also be null on grouped rows whose usage cannot be attributed to a known surface. Values include `chat`, `claude_code`, `cowork`, `office_agent`, `claude_in_chrome`, `claude_design`, `claude-tag`, `chat_cowork_unified`, `claude_meetings`, and `science`. `claude-tag` is Claude Tag, the Claude product in Slack. `chat_cowork_unified` is Chat and Cowork unified, Cowork's features inside claude.ai chat: chat and Cowork usage by a member who has it turned on is reported under this value instead of `chat` or `cowork`. It is accepted as a filter only where Chat and Cowork unified is available. `claude_meetings` is work that Claude Meetings runs for the organization rather than for a user account. Some of that work is reported under `claude_code` instead, including work from before the organization's reports began to show `claude_meetings`. Other Claude Meetings usage, such as Claude using a member's connectors in a meeting, is reported as a member's own usage and not under `claude_meetings`. `science` is Claude Science. Use of the Claude Science plugin in chat and Cowork can be reported under `chat`, `cowork`, or `chat_cowork_unified` instead. `cc_security_autopatch` is work that Claude Security runs for the organization. Some unattributed usage is reported as "other".

    - `rbac_group_id: string or null`

      RBAC group (team) the usage is attributed to, in the public tagged `rbac_group_...` form. The activity resources use the same form for this key, so a team has one ID across resources, and the value round-trips as an `rbac_group_ids[]` filter value. Populated only when `rbac_group_id` is in `group_by[]`. Attribution uses any-membership semantics: a user in several groups contributes their full usage to each of those groups' rows, so the named-group rows overlap and their sum can exceed the organization total. A null value marks the single unassigned row: users in no group on that (UTC) day. For the true organization total, run the same query without `group_by[]`.

    - `requests: number or null`

      Number of API requests in this row's scope. Null when `group_by[]` includes `cost_type` or `token_type` (the count has no per-component attribution; read it from the ungrouped response). For sandbox and code-execution events, this counts execution spans rather than HTTP requests (these rows surface with `product: null`).

    - `slack_channel_id: string or null`

      Slack channel the usage originated from. Populated only when `slack_channel_id` is in `group_by[]`; null for usage outside Slack, for some Claude Tag usage that has no channel recorded, and for usage recorded before channel attribution was enabled.

    - `speed: "fast" or "standard" or null`

      Inference speed mode of the usage or cost: `fast` or `standard`. Null unless `speed` is in `group_by[]`.

      - `"fast"`

      - `"standard"`

    - `token_type: BetaAnalyticsTokenType or null`

      Token type when `group_by[]=token_type` and `cost_type=tokens`; null otherwise.

      - `"cache_creation.ephemeral_1h_input_tokens"`

      - `"cache_creation.ephemeral_5m_input_tokens"`

      - `"cache_read_input_tokens"`

      - `"output_tokens"`

      - `"uncached_input_tokens"`

  - `starting_at: string`

    Start of the time bucket (inclusive) in RFC 3339 format.

    format: date-time

- `data_refreshed_at: string or null`

  RFC 3339 timestamp of the newest data refresh this request reads, determined when the first page is served. Later pages return the same value unless the first page returned null. Null when no export yet covers any part of the requested range, in which case every bucket's `results` list is empty. Buckets beyond this watermark are incomplete; for stable results, set `ending_at` to this value or earlier.

  Data is typically refreshed every 4 hours. Values can be revised as late events arrive and reconciliation runs, until about 7 days after the end of the calendar month the usage falls in; for example, values for October 1 can change until about November 7.

  format: date-time

- `has_more: boolean`

  Whether another page is available. When true, pass `next_page` as the `page` parameter to fetch it.

- `next_page: string or null`

  Opaque cursor for the next page, or null when `has_more` is false. Pass it as the `page` parameter, keeping the other parameters unchanged. A cursor can expire after the underlying data refreshes; the request then returns HTTP 410 and pagination must restart from the first page.

- `organization_id: string`

  ID of the organization.
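
The pagination rules for `next_page` (keep the other parameters unchanged, restart from the first page on HTTP 410) can be sketched as a loop. `fetch_all_pages`, the `page_N.json` file names, and the cap of three restarts are assumptions made for illustration. The cursor is extracted with `sed`, which assumes it contains no escaped quotes; a JSON parser such as `jq` would be more robust.

```bash
# Hypothetical helper: save every page of a query as OUT_DIR/page_N.json.
# Usage: fetch_all_pages OUT_DIR [curl data arguments...]
fetch_all_pages() {
  local out_dir=$1
  shift
  local url='https://api.anthropic.com/v1/organizations/analytics/cost_report'
  local cursor='' n=0 restarts=0 file status
  mkdir -p "$out_dir"
  while :; do
    n=$((n + 1))
    file="$out_dir/page_$n.json"
    # "$@" resends the same filters on every page; only `page` changes.
    status=$(curl -sS -G "$url" -o "$file" -w '%{http_code}' \
      -H 'anthropic-version: 2026-10-21' \
      -H "Authorization: Bearer $ANTHROPIC_API_KEY" \
      "$@" ${cursor:+--data-urlencode "page=$cursor"}) || return 1
    if [ "$status" = 410 ]; then
      # Cursor expired: discard saved pages and start over.
      restarts=$((restarts + 1))
      [ "$restarts" -le 3 ] || return 1   # assumed restart cap
      rm -f "$out_dir"/page_*.json
      cursor=''
      n=0
      continue
    fi
    [ "$status" = 200 ] || return 1
    # A null next_page does not match the pattern, leaving cursor empty.
    # Assumption: the cursor contains no escaped quotes.
    cursor=$(sed -n 's/.*"next_page": *"\([^"]*\)".*/\1/p' "$file")
    [ -n "$cursor" ] || return 0
  done
}
```

For example, `fetch_all_pages ./cost -d 'starting_at=2026-09-01T00:00:00Z' -d 'bucket_width=1h' -d 'limit=168'` writes one file per page. Deleting earlier pages on a restart avoids mixing buckets read from two different data refreshes.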

## Example

```bash
curl -G https://api.anthropic.com/v1/organizations/analytics/cost_report \
    -H 'anthropic-version: 2026-10-21' \
    -H "Authorization: Bearer $ANTHROPIC_API_KEY" \
    -d 'starting_at=2026-09-01T00:00:00Z'
```
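
To break costs down by more than one dimension, the request can carry several `group_by[]` values. This sketch assumes that array parameters are sent by repeating the key once per value; `cost_by_model_and_type` is a hypothetical wrapper name.

```bash
# Hypothetical wrapper: daily cost grouped by model and cost type.
# Usage: cost_by_model_and_type STARTING_AT ENDING_AT
cost_by_model_and_type() {
  # --data-urlencode escapes a "+" in offsets such as +02:00.
  # Assumption: array values are sent by repeating the key.
  curl -sS -G https://api.anthropic.com/v1/organizations/analytics/cost_report \
    -H 'anthropic-version: 2026-10-21' \
    -H "Authorization: Bearer $ANTHROPIC_API_KEY" \
    --data-urlencode "starting_at=$1" \
    --data-urlencode "ending_at=$2" \
    -d 'bucket_width=1d' \
    -d 'limit=31' \
    -d 'group_by[]=model' \
    -d 'group_by[]=cost_type'
}
```

Calling `cost_by_model_and_type 2026-09-01T00:00:00Z 2026-10-01T00:00:00Z` requests 30 daily buckets, which fit within `limit=31`. Because `cost_type` is a grouping dimension here, `requests` is null on every row.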

### Response (200)

```json
{
  "data": [
    {
      "ending_at": "2019-12-27T18:11:19.117Z",
      "results": [
        {
          "amount": "amount",
          "claude_tag_category": "dm",
          "claude_tag_user_id": "U0123ABCDEF",
          "context_window": "0-200k",
          "cost_type": "code_execution",
          "currency": "USD",
          "inference_geo": "global",
          "list_amount": "list_amount",
          "model": "claude-opus-5-5",
          "product": "chat",
          "rbac_group_id": "rbac_group_012rppKaSVsmTo6NqRDXQXNF",
          "requests": 0,
          "slack_channel_id": "C0123ABCDEF",
          "speed": "fast",
          "token_type": "cache_creation.ephemeral_1h_input_tokens"
        }
      ],
      "starting_at": "2019-12-27T18:11:19.117Z"
    }
  ],
  "data_refreshed_at": "2019-12-27T18:11:19.117Z",
  "has_more": true,
  "next_page": "next_page",
  "organization_id": "org_013FP9SaFPBg7Kw7fetjn6cF"
}
```
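
`amount` and `list_amount` are strings in fractional cents, so a total in USD needs a numeric conversion and a division by 100. A minimal sketch, assuming the strings are plain decimal numbers; `sum_usd` is a hypothetical helper and the sample values are made up for illustration.

```bash
# Hypothetical helper: sum one cents field from JSON on stdin and print USD.
# Assumption: values are plain decimal strings such as "1250.5".
sum_usd() {
  # The leading quote keeps "amount" from also matching "list_amount".
  grep -oE "\"$1\": *\"[^\"]*\"" |
    LC_ALL=C awk -F'"' '{ cents += $4 } END { printf "%.4f\n", cents / 100 }'
}

# Illustrative values only, not real API output.
sample='{"results": [
  {"amount": "1250.5", "list_amount": "1500"},
  {"amount": "249.5", "list_amount": "300"}
]}'

printf '%s\n' "$sample" | sum_usd amount        # 15.0000
printf '%s\n' "$sample" | sum_usd list_amount   # 18.0000
```

For an organization total, sum an ungrouped response: rows grouped by `rbac_group_id` overlap, and grouped buckets omit groups beyond the top 100. `awk` uses floating-point arithmetic, so billing reconciliation would be better served by a decimal type.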