---
title: Get Cost Report
url: https://platform.claude.com/docs/en/api/beta/organization/cost_report/retrieve
---

# Get Cost Report

**GET** `/v1/organizations/cost_report`

[Legacy] Get a report of your organization's Claude API costs in USD, aggregated into daily buckets.

This endpoint is part of the legacy Usage and Cost API. For new integrations, use [`GET /v1/organizations/analytics/cost`](https://platform.claude.com/docs/en/api/beta/organization/analytics/cost/list?sdk=http) in the Usage and Cost Analytics API instead. To move an existing integration, see [Migrate from the Usage and Cost API](https://platform.claude.com/docs/en/manage-claude/usage-cost-analytics-api?sdk=http#migrate-from-usage-cost-api).

## Query parameters

- `starting_at: string`

  Time buckets that start on or after this RFC 3339 timestamp will be returned.
  Each time bucket will be snapped to the start of the minute/hour/day in UTC.

  format: date-time

- `bucket_width: optional "1d"`

  Time granularity of the response data. Only daily buckets (`1d`) are available.

  default: 1d

- `ending_at: optional string`

  Returns time buckets that end before this RFC 3339 timestamp.

  format: date-time

- `"group_by[]": optional array of "description" or "workspace_id"`

  Group the results in each time bucket by any subset of the available options.

  - `"description"`

  - `"workspace_id"`

- `limit: optional number`

  Maximum number of time buckets to return in the response.

  default: 7, minimum: 1, maximum: 31

- `page: optional string`

  Set to the `next_page` token from the previous response to fetch the next page.
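
A minimal sketch of how these parameters might be combined in one request, reusing the URL and headers from the Example section. The helper name `cost_report_grouped` is hypothetical, and repeating `group_by[]` once per value is an assumption about how the array is encoded.

```bash
# Hypothetical helper: request daily costs between two RFC 3339 timestamps,
# grouped by both description and workspace.
# Assumption: an array parameter is sent by repeating its key once per value.
cost_report_grouped() {
  curl -sS -G https://api.anthropic.com/v1/organizations/cost_report \
    -H 'anthropic-version: 2026-10-21' \
    -H "Authorization: Bearer $ANTHROPIC_API_KEY" \
    --data-urlencode "starting_at=$1" \
    --data-urlencode "ending_at=$2" \
    -d 'bucket_width=1d' \
    -d 'limit=31' \
    -d 'group_by[]=description' \
    -d 'group_by[]=workspace_id'
}

# Usage (needs ANTHROPIC_API_KEY set):
# cost_report_grouped 2025-08-01T00:00:00Z 2025-08-08T00:00:00Z
```

The timestamps go through `--data-urlencode` so that an offset such as `+02:00` keeps its `+` in the query string.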

## Headers

- `"anthropic-version": optional string`

  The version of the Claude API you want to use.

  Read more about [versioning and our version history](https://platform.claude.com/docs/en/api/versioning?sdk=http).

- `"anthropic-beta": optional array of AnthropicBeta`

  Optional header to specify the beta version(s) you want to use.

  - `string`

  - `"computer-use-2024-10-22"`

  - `"computer-use-2025-01-24"`

  - `"output-128k-2025-02-19"`

  - `"mcp-client-2025-04-04"`

  - `"mcp-client-2025-11-20"`

  - `"dev-full-thinking-2025-05-14"`

  - `"interleaved-thinking-2025-05-14"`

  - `"code-execution-2025-05-22"`

  - `"context-1m-2025-08-07"`

  - `"context-management-2025-06-27"`

  - `"model-context-window-exceeded-2025-08-26"`

  - `"fast-mode-2026-02-01"`

  - `"output-300k-2026-03-24"`

  - `"user-profiles-2026-03-24"`

  - `"user-profiles-2026-08-18"`

  - `"user-profiles-2026-09-04"`

  - `"advisor-tool-2026-03-01"`

  - `"managed-agents-2026-04-01"`

  - `"dreaming-2026-04-21"`

  - `"thinking-token-count-2026-05-13"`

  - `"server-side-fallback-2026-06-01"`

  - `"server-side-fallback-2026-07-01"`

  - `"fallback-credit-2026-06-01"`

  - `"fallback-credit-2026-07-01"`

  - `"agent-memory-2026-07-22"`

  - `"mid-conversation-tool-changes-2026-07-01"`

  - `"compact-2026-01-12"`

  - `"computer-use-2025-11-24"`

  - `"mcp-tunnels-2026-06-22"`

  - `"structured-outputs-2025-11-13"`

  - `"task-budgets-2026-03-13"`

  - `"thinking-display-updates-2026-08-18"`

  - `"mid-conversation-output-config-2026-07-01"`

  - `"thinking-binding-controls-2026-08-01"`

  - `"mid-conversation-system-clear-at-2026-08-21"`

  - `"compact-2026-09-04"`

  - `"inline-tools-2026-09-15"`

  - `"mcp-client-2026-09-15"`

  - `"ce-plugins-2026-09-01"`

  - `"spend-limit-reads-2026-09-26"`

  - `"telemetry-destinations-2026-08-11"`

  - `"webhooks-2026-10-07"`

  - `"admin-user-sign-out-2026-10-08"`

  - `"message-threads-2026-08-12"`

  - `"analytics-usage-cost-2026-08-24"`

  - `"experimental-claude-tag-2026-10-21"`

  - `"admin-ip-allowlist-2026-10-22"`

  - `"ce-claude-code-managed-settings-2026-10-06"`

  - `"ce-connectors-2026-09-16"`

  - `"ce-project-tags-2026-10-09"`

  - `"efs-2026-10-01"`

  - `"google-managed-data-controls-2026-09-01"`

  - `"mcp-client-2026-11-21"`

  - `"platform-efs-attestation-2026-11-05"`

  - `"resumption-2026-10-08"`

  - `"thinking-display-titles-2026-12-01"`

  - `"user-profiles-billing-2026-10-01"`
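
A minimal sketch of building the `anthropic-beta` header from several values, assuming they are sent as one comma-separated list. The helper name `beta_header` is hypothetical, and the two values are picked from the list only to show the format, not because this endpoint needs them.

```bash
# Hypothetical helper: join beta names into a single header line.
# Assumption: multiple values are comma-separated in one header.
beta_header() {
  local IFS=,  # "$*" joins the arguments with the first character of IFS
  printf 'anthropic-beta: %s\n' "$*"
}

beta_header context-1m-2025-08-07 fast-mode-2026-02-01
# prints: anthropic-beta: context-1m-2025-08-07,fast-mode-2026-02-01
```

The output can be passed to curl as `-H "$(beta_header NAME1 NAME2)"`.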

## Returns

- `BetaCostReport object`

  - `data: array of object`

    List of time buckets for this page, oldest first: one per `bucket_width` interval, including intervals with no costs (their `results` list is empty). A page holds at most `limit` buckets.

    - `ending_at: string`

      End of the time bucket (exclusive) in RFC 3339 format.

      format: date-time

    - `results: array of object`

      List of cost items for this time bucket. There may be multiple items if one or more `group_by[]` parameters are specified.

      - `amount: string`

        Cost amount in the lowest currency unit (e.g., cents) as a decimal string. For example, `"123.45"` in `"USD"` represents 123.45 cents, or about `$1.23`.

      - `context_window: BetaAnalyticsContextWindow or null`

        Input context window used. `null` if not grouping by description or for non-token costs.

        - `"0-200k"`

        - `"200k-1M"`

      - `cost_type: "code_execution" or "session_usage" or "tokens" or "web_search" or null`

        Type of cost. `null` if not grouping by description.

        - `"code_execution"`

        - `"session_usage"`

        - `"tokens"`

        - `"web_search"`

      - `currency: string`

        Currency code for the cost amount. Currently always `"USD"`.

      - `description: string or null`

        Description of the cost item. `null` if not grouping by description.

      - `inference_geo: BetaAnalyticsInferenceGeoFilter or null`

        Inference geo used: the request's `inference_geo` parameter if set, otherwise the workspace's `default_inference_geo`.
        For models that do not support specifying `inference_geo`, the value is `"not_available"`. Always `null` if not grouping by inference geo.

        - `"global"`

        - `"not_available"`

        - `"us"`

      - `model: string or null`

        Model name used. `null` if not grouping by description, for non-token costs, or for token costs with no model ID.

      - `service_tier: "batch" or "standard" or null`

        Service tier used. `null` if not grouping by description or for non-token costs.

        - `"batch"`

        - `"standard"`

      - `speed: "standard" or "fast" or null`

        Speed used. `null` if not grouping by description or for non-token costs.

        - `"standard"`

        - `"fast"`

      - `token_type: BetaAnalyticsTokenType or null`

        Type of token. `null` if not grouping by description or for non-token costs.

        - `"cache_creation.ephemeral_1h_input_tokens"`

        - `"cache_creation.ephemeral_5m_input_tokens"`

        - `"cache_read_input_tokens"`

        - `"output_tokens"`

        - `"uncached_input_tokens"`

      - `workspace_id: string or null`

        ID of the workspace this cost is associated with. `null` if not grouping by workspace or for the default workspace.

    - `starting_at: string`

      Start of the time bucket (inclusive) in RFC 3339 format.

      format: date-time

  - `has_more: boolean`

    Indicates whether more results are available on a later page.

  - `next_page: string or null`

    Opaque cursor for the next page, or `null` when `has_more` is false. Pass it as the `page` parameter in the next request.
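
Paging with `next_page` can be sketched as a loop that stops once the cursor is `null`. The helper name `fetch_all_cost_pages` is hypothetical, and resending `starting_at` alongside `page` on every request is an assumption.

```bash
# Hypothetical helper: print every page of the report from a start timestamp.
fetch_all_cost_pages() {
  local start="$1" page="" body
  while :; do
    # Assumption: the original parameters are resent with each page request.
    # The ${page:+...} expansion adds the page parameter only when it is set.
    body=$(curl -sS --fail -G https://api.anthropic.com/v1/organizations/cost_report \
      -H 'anthropic-version: 2026-10-21' \
      -H "Authorization: Bearer $ANTHROPIC_API_KEY" \
      --data-urlencode "starting_at=$start" \
      ${page:+--data-urlencode "page=$page"}) || return 1
    printf '%s\n' "$body"

    # Extract the quoted cursor; a null next_page does not match, leaving it empty.
    page=$(printf '%s\n' "$body" | sed -n 's/.*"next_page": *"\([^"]*\)".*/\1/p')
    [ -n "$page" ] || break
  done
}

# Usage (needs ANTHROPIC_API_KEY set):
# fetch_all_cost_pages 2025-08-01T00:00:00Z
```

The cursor is URL-encoded because it can contain characters such as `=`. The `sed` match keeps the sketch free of dependencies; a real JSON parser is the sturdier choice.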

## Errors

In addition to the general [HTTP errors](https://platform.claude.com/docs/en/api/errors?sdk=http) that any method can return, this endpoint can return the codes below.

Each code is the value of `error.details.error_code` in the response body.

- `report_page_too_large` (HTTP status 400)

  The requested page of the report has more usage than one page can hold. Send a lower `limit` and page through the rest.

- `too_many_report_groups` (HTTP status 400)

  A day in the report has usage in more groups than the report can return. The error message names the endpoint to use instead.
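
One way a client might handle these codes: retry with a lower `limit` on `report_page_too_large`, and stop on any other error. This is a sketch; the helper name `fetch_cost_page` is hypothetical, and halving the limit is an assumed strategy rather than one the API prescribes.

```bash
# Hypothetical helper: fetch one page, lowering limit while the page is too large.
fetch_cost_page() {
  local start="$1" limit="${2:-31}" resp http_status body code
  while :; do
    # -w appends the HTTP status code as the last line of output.
    resp=$(curl -sS -G https://api.anthropic.com/v1/organizations/cost_report \
      -H 'anthropic-version: 2026-10-21' \
      -H "Authorization: Bearer $ANTHROPIC_API_KEY" \
      --data-urlencode "starting_at=$start" \
      -d "limit=$limit" \
      -w '\n%{http_code}') || return 1
    http_status=$(printf '%s\n' "$resp" | tail -n 1)
    body=$(printf '%s\n' "$resp" | sed '$d')

    if [ "$http_status" = 200 ]; then
      printf '%s\n' "$body"
      return 0
    fi

    code=$(printf '%s\n' "$body" | sed -n 's/.*"error_code": *"\([^"]*\)".*/\1/p')
    if [ "$code" = report_page_too_large ] && [ "$limit" -gt 1 ]; then
      # Assumption: halve the limit on each retry (31, 15, 7, 3, 1).
      limit=$((limit / 2))
    else
      # Any other error, or a page still too large at limit=1: report and stop.
      printf '%s\n' "$body" >&2
      return 1
    fi
  done
}

# Usage (needs ANTHROPIC_API_KEY set):
# fetch_cost_page 2025-08-01T00:00:00Z 31
```

`too_many_report_groups` is not retried because it concerns a single day, so a smaller page would not avoid it.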

## Example

```bash
curl -G https://api.anthropic.com/v1/organizations/cost_report \
    -H 'anthropic-version: 2026-10-21' \
    -H "Authorization: Bearer $ANTHROPIC_API_KEY" \
    -d 'starting_at=2024-10-30T23:58:27.427722Z'
```

### Response (200)

```json
{
  "data": [
    {
      "ending_at": "2025-08-02T00:00:00Z",
      "results": [
        {
          "amount": "123.78912",
          "context_window": "0-200k",
          "cost_type": "tokens",
          "currency": "USD",
          "description": "Claude Opus 5.5 Usage - Input Tokens",
          "inference_geo": "global",
          "model": "claude-opus-5-5",
          "service_tier": "standard",
          "speed": "standard",
          "token_type": "cache_creation.ephemeral_1h_input_tokens",
          "workspace_id": "wrkspc_01AbCdEfGhJkLmNpQrStUvWx"
        }
      ],
      "starting_at": "2025-08-01T00:00:00Z"
    }
  ],
  "has_more": true,
  "next_page": "page_MjAyNS0wNS0xNFQwMDowMDowMFo="
}
```
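
Because `amount` is in cents, the `"123.78912"` in this response is about $1.24, not $123.79. A minimal sketch of totaling a response in dollars, assuming every item is in USD; the helper name `total_usd` is hypothetical.

```bash
# Hypothetical helper: read report JSON on stdin and print the total in dollars.
# Assumption: every amount is in USD cents.
total_usd() {
  grep -o '"amount": *"[^"]*"' |
    awk -F'"' '{ cents += $4 } END { printf "%.2f\n", cents / 100 }'
}

# 123.78912 + 123.45 = 247.23912 cents
printf '%s\n' '{"amount": "123.78912"}' '{"amount": "123.45"}' | total_usd
# prints: 2.47
```

Summing in cents and rounding once at the end keeps the fractional cents from being lost item by item. `awk` uses floating point, so a decimal type is a better fit for accounting.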