---
title: Get Current Organization
url: https://platform.claude.com/docs/en/api/beta/organization/retrieve
---

# Get Current Organization

**GET** `/v1/organizations/me`

Retrieve information about the organization associated with the authenticated API key.

## Headers

- `"anthropic-version": optional string`

  The version of the Claude API you want to use.

  See [API versioning](https://platform.claude.com/docs/en/api/versioning?sdk=http) for details on versioning and our version history.
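
Because the header is optional, a script may want to send it only when the caller pins a version. The following is a minimal sketch of that pattern. The `get_org` function and its version argument are hypothetical, and it assumes `ANTHROPIC_API_KEY` is set and is accepted as a bearer token.

```bash
# Hypothetical helper (not part of any SDK): usage is `get_org [version]`.
get_org() {
  version="${1:-}"

  # Reuse the positional parameters to hold the optional header arguments.
  if [ -n "$version" ]; then
    set -- -H "anthropic-version: $version"
  else
    set --
  fi

  # Assumption: ANTHROPIC_API_KEY is set and sent as a bearer token.
  curl -sS https://api.anthropic.com/v1/organizations/me \
    -H "Authorization: Bearer $ANTHROPIC_API_KEY" \
    "$@"
}
```

Calling `get_org 2026-10-21` sends the version header, while `get_org` with no argument omits it.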

## Returns

- `BetaOrganization object`

  - `type: "organization"`

    Object type.

    For Organizations, this is always `"organization"`.

    default: `"organization"`

  - `id: string`

    ID of the Organization.

    format: uuid

  - `name: string`

    Name of the Organization.
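
The constraints on `type` and `id` can be checked on the client side. This is a minimal sketch, assuming the field values have already been extracted from the JSON and that `format: uuid` means the usual 8-4-4-4-12 hexadecimal text form. The `is_uuid` and `check_org` functions are hypothetical.

```bash
# Hypothetical helper: succeeds if $1 matches the 8-4-4-4-12 hex layout.
# Assumption: `format: uuid` refers to this textual form.
is_uuid() {
  printf '%s\n' "$1" |
    grep -Eq '^[0-9a-fA-F]{8}(-[0-9a-fA-F]{4}){3}-[0-9a-fA-F]{12}$'
}

# Hypothetical helper: usage is `check_org <type> <id>`.
# Succeeds only if the type is "organization" and the id looks like a UUID.
check_org() {
  [ "$1" = "organization" ] && is_uuid "$2"
}

if check_org organization 12345678-1234-5678-1234-567812345678; then
  echo "valid"  # prints "valid"
fi
```

The `name` field is left unchecked because its only stated constraint is that it is a string.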

## Example

```bash
# Requires ANTHROPIC_API_KEY to be set in the environment.
curl https://api.anthropic.com/v1/organizations/me \
    -H 'anthropic-version: 2026-10-21' \
    -H "Authorization: Bearer $ANTHROPIC_API_KEY"
```

### Response (200)

```json
{
  "id": "12345678-1234-5678-1234-567812345678",
  "name": "Organization Name",
  "type": "organization"
}
```
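
The body above applies to a `200` response, so a script should check the status code before reading any fields. One possible approach is sketched here. The `fetch_org` function is hypothetical, and treating every status other than `200` as a failure is an assumption.

```bash
# Hypothetical helper: prints the response body on HTTP 200, fails otherwise.
fetch_org() {
  # -w appends a newline and the HTTP status code after the body.
  response=$(curl -sS -w '\n%{http_code}' \
    https://api.anthropic.com/v1/organizations/me \
    -H 'anthropic-version: 2026-10-21' \
    -H "Authorization: Bearer $ANTHROPIC_API_KEY") || return 1

  # The last line is the status code; everything before it is the body.
  http_code=$(printf '%s\n' "$response" | tail -n 1)
  body=$(printf '%s\n' "$response" | sed '$d')

  # Assumption: any status other than 200 is treated as an error.
  if [ "$http_code" != "200" ]; then
    printf 'request failed with HTTP %s: %s\n' "$http_code" "$body" >&2
    return 1
  fi

  printf '%s\n' "$body"
}
```

If `jq` is installed, `fetch_org | jq -r '.id'` extracts the organization ID from the body.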