---
title: Get Deployment
url: https://platform.claude.com/docs/en/api/beta/deployments/retrieve
---

# Get Deployment

**GET** `/v1/deployments/{deployment_id}`

Retrieves a single deployment by its ID.

## Path parameters

- `deployment_id: string`

  Unique identifier of the deployment.

## Headers

- `"anthropic-version": optional string`

  The version of the Claude API you want to use.

  For details, see [versioning and version history](https://platform.claude.com/docs/en/api/versioning?sdk=http).

- `"anthropic-beta": optional array of AnthropicBeta`

  This endpoint is in beta, so requests must include `managed-agents-2026-04-01` in this header even though the header is typed as optional.

  - `string`

  - `"computer-use-2024-10-22"`

  - `"computer-use-2025-01-24"`

  - `"output-128k-2025-02-19"`

  - `"mcp-client-2025-04-04"`

  - `"mcp-client-2025-11-20"`

  - `"dev-full-thinking-2025-05-14"`

  - `"interleaved-thinking-2025-05-14"`

  - `"code-execution-2025-05-22"`

  - `"context-1m-2025-08-07"`

  - `"context-management-2025-06-27"`

  - `"model-context-window-exceeded-2025-08-26"`

  - `"fast-mode-2026-02-01"`

  - `"output-300k-2026-03-24"`

  - `"user-profiles-2026-03-24"`

  - `"user-profiles-2026-08-18"`

  - `"user-profiles-2026-09-04"`

  - `"advisor-tool-2026-03-01"`

  - `"managed-agents-2026-04-01"`

  - `"dreaming-2026-04-21"`

  - `"thinking-token-count-2026-05-13"`

  - `"server-side-fallback-2026-06-01"`

  - `"server-side-fallback-2026-07-01"`

  - `"fallback-credit-2026-06-01"`

  - `"fallback-credit-2026-07-01"`

  - `"agent-memory-2026-07-22"`

  - `"mid-conversation-tool-changes-2026-07-01"`

  - `"compact-2026-01-12"`

  - `"computer-use-2025-11-24"`

  - `"mcp-tunnels-2026-06-22"`

  - `"structured-outputs-2025-11-13"`

  - `"task-budgets-2026-03-13"`

  - `"thinking-display-updates-2026-08-18"`

  - `"mid-conversation-output-config-2026-07-01"`

  - `"thinking-binding-controls-2026-08-01"`

  - `"mid-conversation-system-clear-at-2026-08-21"`

  - `"compact-2026-09-04"`

  - `"inline-tools-2026-09-15"`

  - `"mcp-client-2026-09-15"`

  - `"ce-plugins-2026-09-01"`

  - `"spend-limit-reads-2026-09-26"`

  - `"telemetry-destinations-2026-08-11"`

  - `"webhooks-2026-10-07"`

  - `"admin-user-sign-out-2026-10-08"`

  - `"message-threads-2026-08-12"`

  - `"analytics-usage-cost-2026-08-24"`

  - `"experimental-claude-tag-2026-10-21"`

  - `"admin-ip-allowlist-2026-10-22"`

  - `"ce-claude-code-managed-settings-2026-10-06"`

  - `"ce-connectors-2026-09-16"`

  - `"ce-project-tags-2026-10-09"`

  - `"efs-2026-10-01"`

  - `"google-managed-data-controls-2026-09-01"`

  - `"mcp-client-2026-11-21"`

  - `"platform-efs-attestation-2026-11-05"`

  - `"resumption-2026-10-08"`

  - `"thinking-display-titles-2026-12-01"`

  - `"user-profiles-billing-2026-10-01"`

- `"anthropic-workspace-id": optional string`

  Optional header to select the Workspace for this request. The value is a Workspace ID (for example, `wrkspc_011CZkZaBF1tNoB5wlCeusgy`).

  Only needed for credentials that can act on more than one Workspace. A credential that belongs to a specific Workspace may omit it; if sent, it must match that Workspace.
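
A minimal sketch of how these headers might be assembled, sending `anthropic-workspace-id` only when a Workspace is selected. The helper name `deployment_headers` is hypothetical; the version, beta, and Workspace values are the ones used elsewhere on this page.

```bash
# Hypothetical helper: prints one request header per line.
# $1 (optional) is a Workspace ID.
deployment_headers() {
  local workspace_id="${1:-}"
  printf '%s\n' 'anthropic-version: 2026-10-21'
  # Required while this endpoint is in beta.
  printf '%s\n' 'anthropic-beta: managed-agents-2026-04-01'
  # Only needed for credentials that can act on more than one Workspace.
  if [ -n "$workspace_id" ]; then
    printf 'anthropic-workspace-id: %s\n' "$workspace_id"
  fi
}

deployment_headers                                  # two headers
deployment_headers wrkspc_011CZkZaBF1tNoB5wlCeusgy  # three headers
```

With curl 7.55.0 or later, `-H @file` reads headers from a file, so in bash the output can be passed as `-H @<(deployment_headers "$WORKSPACE_ID")`, where `WORKSPACE_ID` is a variable you define.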

## Returns

- `BetaManagedAgentsDeployment object`

  A deployment is a configured instance of an agent. It binds the agent to everything needed to run it autonomously: an environment, credentials, initial events, and an optional schedule.

  - `type: "deployment"`

  - `id: string`

    Unique identifier for this deployment.

  - `agent: BetaManagedAgentsAgentReference`

    Reference to the agent this deployment runs, resolved to a concrete version.

    - `type: "agent"`

    - `id: string`

    - `version: number`

      format: int32

  - `archived_at: string or null`

    Time the deployment was archived. Null if not archived.

    format: date-time

  - `async_tools: BetaManagedAgentsSessionAsyncTools`

    Whether the agent can keep working and respond to messages while its tool calls run. Applies to each session created from this deployment.

    - `BetaManagedAgentsSessionAsyncToolsEnabled object`

      The agent can keep working while its tool calls run.

      - `type: "enabled"`

    - `BetaManagedAgentsSessionAsyncToolsDisabled object`

      The agent waits for the results of its tool calls before resuming work.

      - `type: "disabled"`

  - `created_at: string`

    Time the deployment was created.

    format: date-time

  - `description: string or null`

    Description of what the deployment does.

  - `environment_id: string`

    ID of the `environment` where sessions run.

  - `initial_events: array of BetaManagedAgentsDeploymentInitialEvent`

    Events sent to each session immediately after creation.

    - `BetaManagedAgentsDeploymentUserMessageEvent object`

      A user message sent to the session.

      - `type: "user.message"`

      - `content: array of BetaManagedAgentsTextBlock or BetaManagedAgentsImageBlock or BetaManagedAgentsDocumentBlock or BetaManagedAgentsRedactedBlock`

        Array of content blocks for the user message.

        - `BetaManagedAgentsTextBlock object`

          Regular text content.

          - `type: "text"`

          - `text: string`

            The text content.

            minLength: 1

        - `BetaManagedAgentsImageBlock object`

          Image content, specified directly as base64 data or referenced by URL or file ID.

          - `type: "image"`

          - `source: BetaManagedAgentsBase64ImageSource or BetaManagedAgentsURLImageSource or BetaManagedAgentsFileImageSource`

            The source of the image data.

            - `BetaManagedAgentsBase64ImageSource object`

              Base64-encoded image data.

              - `type: "base64"`

              - `data: string`

                Base64-encoded image data.

                minLength: 1

              - `media_type: string`

                MIME type of the image (e.g., "image/png", "image/jpeg", "image/gif", "image/webp").

                minLength: 1

            - `BetaManagedAgentsURLImageSource object`

              Image referenced by URL.

              - `type: "url"`

              - `url: string`

                URL of the image to fetch.

                minLength: 1

            - `BetaManagedAgentsFileImageSource object`

              Image referenced by file ID.

              - `type: "file"`

              - `file_id: string`

                ID of a previously uploaded file.

                minLength: 1

        - `BetaManagedAgentsDocumentBlock object`

          Document content, specified directly as base64 data or plain text, or referenced by URL or file ID.

          - `type: "document"`

          - `source: BetaManagedAgentsBase64DocumentSource or BetaManagedAgentsPlainTextDocumentSource or BetaManagedAgentsURLDocumentSource or BetaManagedAgentsFileDocumentSource`

            The source of the document data.

            - `BetaManagedAgentsBase64DocumentSource object`

              Base64-encoded document data.

              - `type: "base64"`

              - `data: string`

                Base64-encoded document data.

                minLength: 1

              - `media_type: string`

                MIME type of the document (e.g., "application/pdf").

                minLength: 1

            - `BetaManagedAgentsPlainTextDocumentSource object`

              Plain text document content.

              - `type: "text"`

              - `data: string`

                The plain text content.

                minLength: 1

              - `media_type: "text/plain"`

                MIME type of the text content. Must be "text/plain".

            - `BetaManagedAgentsURLDocumentSource object`

              Document referenced by URL.

              - `type: "url"`

              - `url: string`

                URL of the document to fetch.

                minLength: 1

            - `BetaManagedAgentsFileDocumentSource object`

              Document referenced by file ID.

              - `type: "file"`

              - `file_id: string`

                ID of a previously uploaded file.

                minLength: 1

          - `context: optional string or null`

            Additional context about the document for the model.

          - `title: optional string or null`

            The title of the document.

        - `BetaManagedAgentsRedactedBlock object`

          Placeholder for content withheld by Anthropic model policy.

          - `type: "redacted"`

    - `BetaManagedAgentsDeploymentUserDefineOutcomeEvent object`

      An outcome the agent should work toward. The agent begins work on receipt.

      - `type: "user.define_outcome"`

      - `description: string`

        What the agent should produce. This is the task specification.

      - `rubric: BetaManagedAgentsFileRubric or BetaManagedAgentsTextRubric`

        How to grade the outcome, given as inline text or as a file reference.

        - `BetaManagedAgentsFileRubric object`

          Rubric referenced by a file uploaded via the Files API.

          - `type: "file"`

          - `file_id: string`

            ID of the rubric file.

        - `BetaManagedAgentsTextRubric object`

          Rubric content provided inline as text.

          - `type: "text"`

          - `content: string`

            Rubric content, as plain text or Markdown. The grader treats it as freeform text.

      - `max_iterations: optional number or null`

        Maximum number of evaluate-and-revise cycles before giving up. Defaults to 3; maximum 20.

        format: int32

    - `BetaManagedAgentsDeploymentSystemMessageEvent object`

      Privileged context for the accompanying turn and all subsequent turns, appended to the session's system context as a `role: "system"` turn rather than replacing the top-level system prompt.

      - `type: "system.message"`

      - `content: array of BetaManagedAgentsSystemContentBlock`

        System content blocks to append. Text-only.

        - `type: "text"`

        - `text: string`

          The text content.

          minLength: 1

  - `metadata: map[string]`

    Arbitrary key-value metadata. Maximum 16 pairs.

  - `name: string`

    Human-readable name.

  - `paused_reason: BetaManagedAgentsDeploymentPausedReason or null`

    Why the deployment is paused. Non-null if and only if `status` is `paused`.

    - `BetaManagedAgentsManualDeploymentPausedReason object`

      The caller invoked the pause endpoint on the deployment.

      - `type: "manual"`

    - `BetaManagedAgentsErrorDeploymentPausedReason object`

      A scheduled run failed with an error that automatically pauses the deployment.

      - `type: "error"`

      - `error: BetaManagedAgentsDeploymentPausedReasonErrorObject`

        The failed run's error.

        - `BetaManagedAgentsEnvironmentArchivedDeploymentPausedReasonErrorObject object`

          The deployment's environment was archived.

          - `type: "environment_archived_error"`

        - `BetaManagedAgentsAgentArchivedDeploymentPausedReasonErrorObject object`

          The deployment's agent was archived.

          - `type: "agent_archived_error"`

        - `BetaManagedAgentsEnvironmentNotFoundDeploymentPausedReasonErrorObject object`

          The deployment's environment no longer exists.

          - `type: "environment_not_found_error"`

        - `BetaManagedAgentsVaultNotFoundDeploymentPausedReasonErrorObject object`

          A vault referenced by the deployment no longer exists.

          - `type: "vault_not_found_error"`

        - `BetaManagedAgentsFileNotFoundDeploymentPausedReasonErrorObject object`

          A file resource referenced by the deployment no longer exists.

          - `type: "file_not_found_error"`

        - `BetaManagedAgentsSessionResourceNotFoundDeploymentPausedReasonErrorObject object`

          A referenced resource no longer exists and its kind was not reported.

          - `type: "session_resource_not_found_error"`

        - `BetaManagedAgentsWorkspaceArchivedDeploymentPausedReasonErrorObject object`

          The deployment's workspace was archived.

          - `type: "workspace_archived_error"`

        - `BetaManagedAgentsOrganizationDisabledDeploymentPausedReasonErrorObject object`

          The deployment's organization is disabled.

          - `type: "organization_disabled_error"`

        - `BetaManagedAgentsMemoryStoreArchivedDeploymentPausedReasonErrorObject object`

          A memory store referenced by the deployment is archived.

          - `type: "memory_store_archived_error"`

        - `BetaManagedAgentsSkillNotFoundDeploymentPausedReasonErrorObject object`

          A skill referenced by the deployment's agent no longer exists.

          - `type: "skill_not_found_error"`

        - `BetaManagedAgentsVaultArchivedDeploymentPausedReasonErrorObject object`

          A vault referenced by the deployment is archived.

          - `type: "vault_archived_error"`

        - `BetaManagedAgentsUnknownDeploymentPausedReasonErrorObject object`

          An unrecognized error auto-paused the deployment. A fallback variant; matches a run whose `error.type` is `unknown_error`.

          - `type: "unknown_error"`

        - `BetaManagedAgentsSelfHostedResourcesUnsupportedDeploymentPausedReasonErrorObject object`

          The deployment configures resources, but its environment is self-hosted and cannot mount them.

          - `type: "self_hosted_resources_unsupported_error"`

        - `BetaManagedAgentsMCPEgressBlockedDeploymentPausedReasonErrorObject object`

          An MCP server host used by the deployment's agent is blocked by the environment's network policy.

          - `type: "mcp_egress_blocked_error"`

  - `resources: array of BetaManagedAgentsSessionResourceConfig`

    Resources attached to sessions created from this deployment. Echoes the input minus write-only credentials.

    - `BetaManagedAgentsGitHubRepositoryResourceConfig object`

      A GitHub repository mounted into each session's container. The authorization token is write-only and never returned.

      - `type: "github_repository"`

      - `url: string`

        GitHub URL of the repository.

      - `checkout: optional BetaManagedAgentsBranchCheckout or BetaManagedAgentsCommitCheckout or null`

        Branch or commit to check out. Defaults to the repository's default branch.

        - `BetaManagedAgentsBranchCheckout object`

          - `type: "branch"`

          - `name: string`

            Branch name to check out.

            minLength: 1, maxLength: 255

        - `BetaManagedAgentsCommitCheckout object`

          - `type: "commit"`

          - `sha: string`

            Full commit SHA to check out.

            minLength: 7, maxLength: 64, pattern: `^[0-9a-fA-F]+$`

      - `mount_path: optional string or null`

        Mount path in the container. Defaults to `/workspace/<repo-name>`.

    - `BetaManagedAgentsFileResourceConfig object`

      A file mounted into each session's container.

      - `type: "file"`

      - `file_id: string`

        ID of a previously uploaded file.

      - `mount_path: optional string or null`

        Mount path in the container. Defaults to `/mnt/session/uploads/<file_id>`.

    - `BetaManagedAgentsMemoryStoreResourceConfig object`

      A memory store attached to each session created from this deployment.

      - `type: "memory_store"`

      - `memory_store_id: string`

        The memory store ID (`memstore_...`). Must belong to the caller's organization and workspace.

      - `access: optional "read_write" or "read_only" or null`

        Access mode for the mounted store. Defaults to `read_write`. `read_only` mounts the store as a read-only filesystem.

        - `"read_write"`

        - `"read_only"`

      - `instructions: optional string or null`

        Per-attachment guidance for the agent on how to use this store. Rendered into the memory section of the system prompt. Maximum 4096 characters.

  - `schedule: BetaManagedAgentsSchedule or null`

    Recurring cron schedule. When present, scheduled execution is enabled; null means the deployment runs only when triggered manually. The cron variant includes computed timestamps (upcoming run times and last run).

    - `type: "cron"`

    - `expression: string`

      5-field POSIX cron expression: minute hour day-of-month month day-of-week (e.g., "0 9 * * 1-5" for weekdays at 9am). Day-of-week is 0-7 where 0 and 7 both mean Sunday. Extended cron syntax - seconds or year fields, and the special characters L, W, #, and ? - is not supported, nor are predefined shortcuts (@daily).

      minLength: 1, maxLength: 256

    - `timezone: string`

      IANA timezone identifier (e.g., "America/Los_Angeles", "UTC").

      minLength: 1

    - `last_run_at: optional string or null`

      Actual start time of the most recent scheduled run. Null until a scheduled run completes; preserved after the deployment is archived. Manual runs do not update this field.

      format: date-time

    - `upcoming_runs_at: optional array of string`

      Up to 5 timestamps of upcoming cron occurrences. Non-empty for active and paused deployments (for a paused deployment, it reflects what the schedule would do if unpaused); empty once the deployment is archived (`archived_at` set). Each occurrence is offset by a small per-schedule jitter, so a run starts at or shortly after its listed time.

  - `status: BetaManagedAgentsDeploymentStatus`

    Computed status of the deployment: `active` or `paused`. Archived deployments report `active` with `archived_at` set.

    - `"active"`

      The deployment is active and can run sessions. Archived deployments also report this status; check `archived_at` to distinguish them.

    - `"paused"`

      The deployment is paused. Autonomous triggers are suppressed; manual runs are still permitted.

  - `updated_at: string`

    Time the deployment was last updated.

    format: date-time

  - `vault_ids: array of string`

    Vault IDs supplying stored credentials for sessions created from this deployment.

  - `budget: optional BetaManagedAgentsBudgetLimit or null`

    Spend ceiling applied to each session created from this deployment. Absent when no budget is set.

    - `type: "limit"`

    - `max_list_cost: BetaMonetaryAmount`

      Maximum list cost the session may accrue. List price is used regardless of any negotiated discount, so the cap triggers at or before the point where the actual charge reaches this amount.

      - `amount: string`

        Amount in minor units of the currency, as an integer decimal string with no leading zeros: "2500" is $25.00 and "50" is fifty cents. The value is a string rather than a number so that no floating-point rounding is ever applied.

        maxLength: 19, pattern: `^(0|[1-9]\d*)$`

      - `currency: BetaCurrency`

        Uppercase ISO 4217 currency code. `USD` is currently the only supported currency; the accepted set is closed and grows only when a new currency is priced.
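
Because archived deployments still report `status: "active"`, `status` alone does not say whether a deployment is live. A minimal sketch of combining `status`, `archived_at`, and `paused_reason.type`; the helper name `deployment_state` and its output labels are hypothetical, and it assumes JSON null arrives as the literal string `null`.

```bash
# Hypothetical helper. Arguments: status, archived_at, paused_reason.type.
# Assumption: JSON null is passed as the literal string "null".
deployment_state() {
  local status="$1" archived_at="$2" reason="${3:-null}"
  # Check archived_at first: archived deployments also report "active".
  if [ "$archived_at" != "null" ]; then
    echo "archived"
  elif [ "$status" = "paused" ]; then
    # paused_reason is non-null whenever status is "paused".
    echo "paused ($reason)"
  else
    echo "active"
  fi
}

deployment_state active null                  # active
deployment_state active 2026-03-20T00:00:00Z  # archived (illustrative timestamp)
deployment_state paused null manual           # paused (manual)
```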
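
The `mount_path` field on a resource may be null, in which case the documented default applies. One way to work out the effective path is sketched here; the helper name, the sample URL, and the sample file ID are hypothetical. The repository `url` has the plain `https://github.com/{owner}/{repo}` form with no `.git` suffix, so the helper takes `<repo-name>` from the last URL segment.

```bash
# Hypothetical helper. Arguments: resource type, url or file_id, mount_path.
# Assumption: JSON null is passed as the literal string "null".
effective_mount_path() {
  local type="$1" ref="$2" mount_path="${3:-null}" repo
  # An explicit mount_path always wins over the default.
  if [ "$mount_path" != "null" ]; then
    printf '%s\n' "$mount_path"
    return 0
  fi
  case "$type" in
    github_repository)
      # url is https://github.com/{owner}/{repo}; take the last segment.
      repo="${ref%/}"
      repo="${repo##*/}"
      printf '/workspace/%s\n' "$repo"
      ;;
    file)
      printf '/mnt/session/uploads/%s\n' "$ref"
      ;;
    *)
      return 1 # no mount_path field is documented for other types
      ;;
  esac
}

# Hypothetical sample values.
effective_mount_path github_repository https://github.com/example-org/orders  # /workspace/orders
effective_mount_path file file_example                                        # /mnt/session/uploads/file_example
```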
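
To read a `schedule.expression`, it can help to label its five fields and flag the syntax listed as unsupported. This is a rough client-side sketch, not the server's validation: the helper name `explain_cron` is hypothetical, it does not check numeric ranges, and it assumes numeric fields.

```bash
# Hypothetical helper: labels the five fields of a cron expression.
# Runs in a subshell so that "set -f" does not leak to the caller.
explain_cron() (
  set -f      # keep "*" literal instead of expanding it to file names
  set -- $1   # intentionally unquoted: split on whitespace
  if [ "$#" -ne 5 ]; then
    # Catches seconds or year fields and shortcuts such as @daily.
    echo "expected 5 fields, got $#" >&2
    exit 1
  fi
  case "$*" in
    *[LW#?]*)
      # Assumption: numeric fields, so names like JUL or WED are rejected too.
      echo "unsupported special character" >&2
      exit 1
      ;;
  esac
  printf 'minute=%s hour=%s day-of-month=%s month=%s day-of-week=%s\n' "$@"
)

explain_cron "0 9 * * 1-5"
# minute=0 hour=9 day-of-month=* month=* day-of-week=1-5
```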
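
The `budget.max_list_cost.amount` string can be formatted without converting it to a number. A minimal sketch for `USD`, assuming two minor-unit digits as in the "2500" and "50" examples; the helper name `format_usd` is hypothetical.

```bash
# Hypothetical helper: formats a USD amount given in minor units (cents).
format_usd() {
  local amount="$1" dollars cents
  # Mirror the documented pattern: digits only, no leading zeros.
  case "$amount" in
    '' | *[!0-9]* | 0?*) return 1 ;;
  esac
  [ "${#amount}" -le 19 ] || return 1
  # Left-pad to three digits so there is always a dollars part.
  while [ "${#amount}" -lt 3 ]; do
    amount="0$amount"
  done
  # Assumption: two minor-unit digits, split off as the last two characters.
  dollars="${amount%??}"
  cents="${amount#"$dollars"}"
  printf '$%s.%s\n' "$dollars" "$cents"
}

format_usd 2500  # $25.00
format_usd 50    # $0.50
```

String slicing avoids both floating-point rounding and overflow: a 19-digit amount can exceed the largest signed 64-bit integer (9223372036854775807).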

## Example

```bash
curl "https://api.anthropic.com/v1/deployments/$DEPLOYMENT_ID" \
    -H 'anthropic-version: 2026-10-21' \
    -H 'anthropic-beta: managed-agents-2026-04-01' \
    -H "Authorization: Bearer $ANTHROPIC_API_KEY"
```
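
By default, curl exits with status 0 even when the server returns an HTTP error. A minimal sketch of the same request wrapped for scripts, assuming curl 7.76.0 or later for `--fail-with-body`; the function name `get_deployment` is hypothetical.

```bash
# Hypothetical wrapper around the request above. $1 is the deployment ID.
get_deployment() {
  if [ -z "${1:-}" ]; then
    echo "usage: get_deployment DEPLOYMENT_ID" >&2
    return 2
  fi
  # --fail-with-body (assumes curl 7.76.0+) exits non-zero on HTTP 400 and
  # above while still printing the response body.
  curl --silent --show-error --fail-with-body \
      "https://api.anthropic.com/v1/deployments/$1" \
      -H 'anthropic-version: 2026-10-21' \
      -H 'anthropic-beta: managed-agents-2026-04-01' \
      -H "Authorization: Bearer $ANTHROPIC_API_KEY"
}
```

A caller can then branch on the exit status, for example `get_deployment "$DEPLOYMENT_ID" > deployment.json || echo "request failed" >&2`.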

### Response (200)

```json
{
  "id": "depl_011CZkZcDH3vPqd7xnEfwTai",
  "agent": {
    "id": "agent_011CZkYpogX7uDKUyvBTophP",
    "type": "agent",
    "version": 1
  },
  "archived_at": null,
  "async_tools": {
    "type": "disabled"
  },
  "created_at": "2026-03-15T10:00:00Z",
  "description": "Compiles yesterday's orders into a report every weekday morning.",
  "environment_id": "env_011CZkZ9X2dpNyB7HsEFoRfW",
  "initial_events": [
    {
      "content": [
        {
          "text": "Compile yesterday's orders into report.md.",
          "type": "text"
        }
      ],
      "type": "user.message"
    }
  ],
  "metadata": {},
  "name": "Daily order report",
  "paused_reason": null,
  "resources": [],
  "schedule": {
    "expression": "0 9 * * 1-5",
    "timezone": "America/Los_Angeles",
    "type": "cron",
    "last_run_at": "2026-03-16T16:00:09Z",
    "upcoming_runs_at": [
      "2026-03-17T16:00:00Z",
      "2026-03-18T16:00:00Z"
    ]
  },
  "status": "active",
  "type": "deployment",
  "updated_at": "2026-03-15T10:00:00Z",
  "vault_ids": [
    "vlt_011CZkZDLs7fYzm1hXNPeRjv"
  ],
  "budget": {
    "max_list_cost": {
      "amount": "2500",
      "currency": "USD"
    },
    "type": "limit"
  }
}
```
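
Several response fields can be null or absent (`schedule`, `paused_reason`, `budget`), so a script needs fallbacks for them. A minimal sketch assuming `jq` is installed; the function name `summarize_deployment` and the fallback labels are hypothetical, and the input is a trimmed copy of the response above.

```bash
# Hypothetical helper: reads a deployment JSON object on stdin.
# Assumption: jq is available on PATH.
summarize_deployment() {
  jq -r '[
    .name,
    # Null schedule or empty list: nothing is scheduled.
    (.schedule.upcoming_runs_at[0] // "no upcoming run"),
    # Prefer the specific error type, then the reason type.
    (.paused_reason.error.type // .paused_reason.type // "not paused"),
    (if .budget
     then "\(.budget.max_list_cost.amount) \(.budget.max_list_cost.currency) minor units"
     else "no budget" end)
  ] | join(" | ")'
}

summarize_deployment <<'EOF'
{
  "name": "Daily order report",
  "paused_reason": null,
  "schedule": {"upcoming_runs_at": ["2026-03-17T16:00:00Z", "2026-03-18T16:00:00Z"]},
  "budget": {"max_list_cost": {"amount": "2500", "currency": "USD"}, "type": "limit"}
}
EOF
# Daily order report | 2026-03-17T16:00:00Z | not paused | 2500 USD minor units
```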
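
In the response above, the expression says hour 9 while `upcoming_runs_at` says 16:00, because those timestamps are in UTC and the schedule's timezone is `America/Los_Angeles`. A quick check, assuming GNU `date` and an installed IANA time zone database; the helper name `to_schedule_time` is hypothetical.

```bash
# Hypothetical helper. Arguments: UTC timestamp, IANA timezone identifier.
# Assumption: GNU date (for -d) and system time zone data are available.
to_schedule_time() {
  LC_ALL=C TZ="$2" date -d "$1" '+%a %Y-%m-%d %H:%M %Z'
}

to_schedule_time 2026-03-17T16:00:00Z America/Los_Angeles  # Tue 2026-03-17 09:00 PDT
to_schedule_time 2026-03-18T16:00:00Z America/Los_Angeles  # Wed 2026-03-18 09:00 PDT
```

Both occurrences fall on weekdays at 09:00 local time, which matches `0 9 * * 1-5`.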

## Example (Claude Platform on AWS)

```bash
curl "https://aws-external-anthropic.$AWS_REGION.api.aws/v1/deployments/$DEPLOYMENT_ID" \
    -H 'anthropic-version: 2026-10-21' \
    -H 'anthropic-beta: managed-agents-2026-04-01' \
    --aws-sigv4 "aws:amz:$AWS_REGION:aws-external-anthropic" \
    --user "$AWS_ACCESS_KEY_ID:$AWS_SECRET_ACCESS_KEY" \
    -H "x-amz-security-token: $AWS_SESSION_TOKEN" \
    -H "anthropic-workspace-id: $ANTHROPIC_AWS_WORKSPACE_ID"
```

## Example (Google Cloud, Anthropic managed)

```bash
curl "https://claude.googleapis.com/v1/projects/$ANTHROPIC_GOOGLE_CLOUD_PROJECT/locations/global/workspaces/$ANTHROPIC_GOOGLE_CLOUD_WORKSPACE_ID/invoke/v1/deployments/$DEPLOYMENT_ID" \
    -H 'anthropic-version: 2026-10-21' \
    -H 'anthropic-beta: managed-agents-2026-04-01' \
    -H "Authorization: Bearer $(gcloud auth application-default print-access-token)"
```