---
title: Get Deployment Run
url: https://platform.claude.com/docs/en/api/beta/deployment_runs/retrieve
---

# Get Deployment Run

**GET** `/v1/deployment_runs/{deployment_run_id}`

Retrieves a single deployment run by its ID.

## Path parameters

- `deployment_run_id: string`

  Unique identifier of the deployment run.

## Headers

- `"anthropic-version": optional string`

  The version of the Claude API you want to use.

  Read more about [versioning and our version history](https://platform.claude.com/docs/en/api/versioning?sdk=http).

- `"anthropic-beta": optional array of AnthropicBeta`

  This endpoint is in beta: although the header is typed as optional, requests must include `managed-agents-2026-04-01` in it.

  - `string`

  - `"computer-use-2024-10-22"`

  - `"computer-use-2025-01-24"`

  - `"output-128k-2025-02-19"`

  - `"mcp-client-2025-04-04"`

  - `"mcp-client-2025-11-20"`

  - `"dev-full-thinking-2025-05-14"`

  - `"interleaved-thinking-2025-05-14"`

  - `"code-execution-2025-05-22"`

  - `"context-1m-2025-08-07"`

  - `"context-management-2025-06-27"`

  - `"model-context-window-exceeded-2025-08-26"`

  - `"fast-mode-2026-02-01"`

  - `"output-300k-2026-03-24"`

  - `"user-profiles-2026-03-24"`

  - `"user-profiles-2026-08-18"`

  - `"user-profiles-2026-09-04"`

  - `"advisor-tool-2026-03-01"`

  - `"managed-agents-2026-04-01"`

  - `"dreaming-2026-04-21"`

  - `"thinking-token-count-2026-05-13"`

  - `"server-side-fallback-2026-06-01"`

  - `"server-side-fallback-2026-07-01"`

  - `"fallback-credit-2026-06-01"`

  - `"fallback-credit-2026-07-01"`

  - `"agent-memory-2026-07-22"`

  - `"mid-conversation-tool-changes-2026-07-01"`

  - `"compact-2026-01-12"`

  - `"computer-use-2025-11-24"`

  - `"mcp-tunnels-2026-06-22"`

  - `"structured-outputs-2025-11-13"`

  - `"task-budgets-2026-03-13"`

  - `"thinking-display-updates-2026-08-18"`

  - `"mid-conversation-output-config-2026-07-01"`

  - `"thinking-binding-controls-2026-08-01"`

  - `"mid-conversation-system-clear-at-2026-08-21"`

  - `"compact-2026-09-04"`

  - `"inline-tools-2026-09-15"`

  - `"mcp-client-2026-09-15"`

  - `"ce-plugins-2026-09-01"`

  - `"spend-limit-reads-2026-09-26"`

  - `"telemetry-destinations-2026-08-11"`

  - `"webhooks-2026-10-07"`

  - `"admin-user-sign-out-2026-10-08"`

  - `"message-threads-2026-08-12"`

  - `"analytics-usage-cost-2026-08-24"`

  - `"experimental-claude-tag-2026-10-21"`

  - `"admin-ip-allowlist-2026-10-22"`

  - `"ce-claude-code-managed-settings-2026-10-06"`

  - `"ce-connectors-2026-09-16"`

  - `"ce-project-tags-2026-10-09"`

  - `"efs-2026-10-01"`

  - `"google-managed-data-controls-2026-09-01"`

  - `"mcp-client-2026-11-21"`

  - `"platform-efs-attestation-2026-11-05"`

  - `"resumption-2026-10-08"`

  - `"thinking-display-titles-2026-12-01"`

  - `"user-profiles-billing-2026-10-01"`

- `"anthropic-workspace-id": optional string`

  Optional header to select the Workspace for this request. The value is a Workspace ID (for example, `wrkspc_011CZkZaBF1tNoB5wlCeusgy`).

  Only needed for credentials that can act on more than one Workspace. A credential that belongs to a specific Workspace may omit it; if sent, it must match that Workspace.
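
The header rules above can be sketched as a small wrapper that always sends the beta header and adds the Workspace header only when one is configured. The function name `get_deployment_run` and the variable `ANTHROPIC_WORKSPACE_ID` are hypothetical; the URL, version value, and authentication header are copied from the Example section of this page.

```bash
# Hypothetical helper: fetch one deployment run by ID.
get_deployment_run() {
  local run_id="$1"

  # Reuse the positional parameters as the list of curl header arguments.
  set -- -H 'anthropic-version: 2026-10-21' \
         -H 'anthropic-beta: managed-agents-2026-04-01' \
         -H "Authorization: Bearer $ANTHROPIC_API_KEY"

  # Assumption: ANTHROPIC_WORKSPACE_ID is set only when a Workspace must be selected.
  if [ -n "${ANTHROPIC_WORKSPACE_ID:-}" ]; then
    set -- "$@" -H "anthropic-workspace-id: $ANTHROPIC_WORKSPACE_ID"
  fi

  # -sS hides the progress meter but still prints transport errors.
  curl -sS "$@" "https://api.anthropic.com/v1/deployment_runs/$run_id"
}
```

Call it as `get_deployment_run "$DEPLOYMENT_RUN_ID"`. Leaving the variable unset suits a credential that belongs to a single Workspace, since it avoids sending a value that might not match.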

## Returns

- `BetaManagedAgentsDeploymentRun object`

  A persistent, append-only record of a single deployment execution. It records whether session creation succeeded or failed; it does not track the session's lifecycle.

  - `type: "deployment_run"`

  - `id: string`

    Unique identifier for this run (`drun_...`).

  - `agent: BetaManagedAgentsAgentReference`

    Snapshot of the agent at the time the run fired. Always fully resolved, because deployments pin both the agent and its version.

    - `type: "agent"`

    - `id: string`

    - `version: number`

      format: int32

  - `created_at: string`

    Time this run record was persisted.

    format: date-time

  - `deployment_id: string`

    ID of the deployment that produced this run.

  - `error: BetaManagedAgentsEnvironmentArchivedRunErrorObject or BetaManagedAgentsAgentArchivedRunErrorObject or BetaManagedAgentsEnvironmentNotFoundRunErrorObject or 13 more or null`

    Populated on creation failure. Null on success. Exactly one of `session_id` or `error` is non-null.

    - `BetaManagedAgentsEnvironmentArchivedRunErrorObject object`

      The deployment's environment was archived.

      - `type: "environment_archived_error"`

      - `message: string`

        Human-readable error description.

    - `BetaManagedAgentsAgentArchivedRunErrorObject object`

      The deployment's agent was archived.

      - `type: "agent_archived_error"`

      - `message: string`

        Human-readable error description.

    - `BetaManagedAgentsEnvironmentNotFoundRunErrorObject object`

      The deployment's environment no longer exists.

      - `type: "environment_not_found_error"`

      - `message: string`

        Human-readable error description.

    - `BetaManagedAgentsVaultNotFoundRunErrorObject object`

      A vault referenced by the deployment no longer exists.

      - `type: "vault_not_found_error"`

      - `message: string`

        Human-readable error description.

    - `BetaManagedAgentsVaultArchivedRunErrorObject object`

      A vault referenced by the deployment is archived.

      - `type: "vault_archived_error"`

      - `message: string`

        Human-readable error description.

    - `BetaManagedAgentsFileNotFoundRunErrorObject object`

      A file resource referenced by the deployment no longer exists.

      - `type: "file_not_found_error"`

      - `message: string`

        Human-readable error description.

    - `BetaManagedAgentsMemoryStoreArchivedRunErrorObject object`

      A memory store referenced by the deployment is archived.

      - `type: "memory_store_archived_error"`

      - `message: string`

        Human-readable error description.

    - `BetaManagedAgentsSkillNotFoundRunErrorObject object`

      A skill referenced by the deployment's agent no longer exists.

      - `type: "skill_not_found_error"`

      - `message: string`

        Human-readable error description.

    - `BetaManagedAgentsSessionResourceNotFoundRunErrorObject object`

      A referenced resource no longer exists and its kind was not reported.

      - `type: "session_resource_not_found_error"`

      - `message: string`

        Human-readable error description.

    - `BetaManagedAgentsWorkspaceArchivedRunErrorObject object`

      The deployment's workspace was archived.

      - `type: "workspace_archived_error"`

      - `message: string`

        Human-readable error description.

    - `BetaManagedAgentsOrganizationDisabledRunErrorObject object`

      The deployment's organization is disabled.

      - `type: "organization_disabled_error"`

      - `message: string`

        Human-readable error description.

    - `BetaManagedAgentsSessionRateLimitedRunErrorObject object`

      Session creation was rejected due to rate limiting. The schedule keeps firing; subsequent runs may succeed.

      - `type: "session_rate_limited_error"`

      - `message: string`

        Human-readable error description.

    - `BetaManagedAgentsSessionCreationRejectedRunErrorObject object`

      The session create request was rejected with a non-retryable validation error.

      - `type: "session_creation_rejected_error"`

      - `message: string`

        Human-readable error description.

    - `BetaManagedAgentsUnknownRunErrorObject object`

      An unknown or unexpected error caused the run to fail. This is a fallback variant; clients that do not recognize a new error type can match on `message` alone.

      - `type: "unknown_error"`

      - `message: string`

        Human-readable error description.

    - `BetaManagedAgentsSelfHostedResourcesUnsupportedRunErrorObject object`

      The deployment configures resources, but its environment is self-hosted and cannot mount them.

      - `type: "self_hosted_resources_unsupported_error"`

      - `message: string`

        Human-readable error description.

    - `BetaManagedAgentsMCPEgressBlockedRunErrorObject object`

      An MCP server host used by the deployment's agent is blocked by the environment's network policy.

      - `type: "mcp_egress_blocked_error"`

      - `message: string`

        Human-readable error description.

  - `session_id: string or null`

    Populated on success. Null on creation failure. Exactly one of `session_id` or `error` is non-null.

  - `trigger_context: BetaManagedAgentsTriggerContext`

    What triggered this run, along with any trigger-specific metadata.

    - `BetaManagedAgentsScheduleTriggerContext object`

      The run was fired by the deployment's cron schedule.

      - `type: "schedule"`

      - `scheduled_at: string`

        The UTC instant at which the cron expression matched in the configured timezone, before jitter is applied. At most one run is recorded per (`deployment_id`, `scheduled_at`) pair.

        format: date-time

    - `BetaManagedAgentsManualTriggerContext object`

      The run was started manually by creating a session directly against the deployment.

      - `type: "manual"`
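
One way a client might act on the `error` variants above is to group the `type` values by likely follow-up. The sketch below is one possible grouping, not part of the API: the function name `triage_run_error` and the four labels it prints are hypothetical, while the `type` strings come from the schema.

```bash
# Hypothetical helper: map an error.type value to a suggested follow-up.
# The labels (wait, fix-reference, fix-config, read-message) are illustrative.
triage_run_error() {
  case "$1" in
    # The schedule keeps firing, so a later run may succeed on its own.
    session_rate_limited_error)
      echo "wait" ;;
    # Something the deployment depends on is archived, missing, or disabled.
    *_archived_error | *_not_found_error | organization_disabled_error)
      echo "fix-reference" ;;
    # The request or environment settings were rejected as configured.
    session_creation_rejected_error | self_hosted_resources_unsupported_error | mcp_egress_blocked_error)
      echo "fix-config" ;;
    # unknown_error and any unrecognized type: fall back to error.message.
    *)
      echo "read-message" ;;
  esac
}

triage_run_error vault_not_found_error   # prints "fix-reference"
```

The catch-all branch keeps the client working if new error types are added later.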

## Example

```bash
# Requires DEPLOYMENT_RUN_ID and ANTHROPIC_API_KEY to be set.
curl "https://api.anthropic.com/v1/deployment_runs/$DEPLOYMENT_RUN_ID" \
    -H 'anthropic-version: 2026-10-21' \
    -H 'anthropic-beta: managed-agents-2026-04-01' \
    -H "Authorization: Bearer $ANTHROPIC_API_KEY"
```

### Response (200)

```json
{
  "id": "id",
  "agent": {
    "id": "agent_011CZkYqphY8vELVzwCUpqiQ",
    "type": "agent",
    "version": 1
  },
  "created_at": "2019-12-27T18:11:19.117Z",
  "deployment_id": "deployment_id",
  "error": {
    "message": "message",
    "type": "environment_archived_error"
  },
  "session_id": "session_id",
  "trigger_context": {
    "scheduled_at": "2019-12-27T18:11:19.117Z",
    "type": "schedule"
  },
  "type": "deployment_run"
}
```
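
A minimal sketch of reading a response body of this shape, assuming `jq` is installed. It branches on the two unions in the record: `session_id` versus `error`, and the `trigger_context` type. The function name `summarize_run` and the output format are hypothetical.

```bash
# Hypothetical helper: read a deployment run JSON object on stdin and
# print a one-line summary. Assumes jq is installed.
summarize_run() {
  jq -r '
    # Only schedule triggers carry scheduled_at.
    (if .trigger_context.type == "schedule"
     then "schedule@\(.trigger_context.scheduled_at)"
     else .trigger_context.type
     end) as $trigger
    # Exactly one of session_id or error should be non-null.
    | if (.session_id == null) == (.error == null) then
        error("expected exactly one of session_id or error")
      elif .error != null then
        "\(.id) [\($trigger)] failed: \(.error.type): \(.error.message)"
      else
        "\(.id) [\($trigger)] created session \(.session_id)"
      end
  '
}
```

Pipe the output of the `curl` request into `summarize_run`. A "created session" line means only that session creation succeeded, not that the session later finished.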

## Example (Claude Platform on AWS)

```bash
# Signs the request with AWS Signature Version 4 using the AWS credential variables.
curl "https://aws-external-anthropic.$AWS_REGION.api.aws/v1/deployment_runs/$DEPLOYMENT_RUN_ID" \
    -H 'anthropic-version: 2026-10-21' \
    -H 'anthropic-beta: managed-agents-2026-04-01' \
    --aws-sigv4 "aws:amz:$AWS_REGION:aws-external-anthropic" \
    --user "$AWS_ACCESS_KEY_ID:$AWS_SECRET_ACCESS_KEY" \
    -H "x-amz-security-token: $AWS_SESSION_TOKEN" \
    -H "anthropic-workspace-id: $ANTHROPIC_AWS_WORKSPACE_ID"
```
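
AWS issues a session token only with temporary credentials. The sketch below sends `x-amz-security-token` only when `AWS_SESSION_TOKEN` is set. It assumes the endpoint also accepts long-term access keys and that curl is 7.75.0 or later (the first release with `--aws-sigv4`); the function name `get_deployment_run_aws` is hypothetical.

```bash
# Hypothetical helper: fetch one deployment run with a SigV4-signed request.
get_deployment_run_aws() {
  local run_id="$1"

  # Reuse the positional parameters as the list of curl arguments.
  set -- -H 'anthropic-version: 2026-10-21' \
         -H 'anthropic-beta: managed-agents-2026-04-01' \
         -H "anthropic-workspace-id: $ANTHROPIC_AWS_WORKSPACE_ID" \
         --aws-sigv4 "aws:amz:$AWS_REGION:aws-external-anthropic" \
         --user "$AWS_ACCESS_KEY_ID:$AWS_SECRET_ACCESS_KEY"

  # Assumption: long-term keys (no session token) are accepted by the endpoint.
  if [ -n "${AWS_SESSION_TOKEN:-}" ]; then
    set -- "$@" -H "x-amz-security-token: $AWS_SESSION_TOKEN"
  fi

  curl -sS "$@" \
    "https://aws-external-anthropic.$AWS_REGION.api.aws/v1/deployment_runs/$run_id"
}
```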

## Example (Google Cloud, Anthropic managed)

```bash
# Authenticates with an access token from gcloud Application Default Credentials.
curl "https://claude.googleapis.com/v1/projects/$ANTHROPIC_GOOGLE_CLOUD_PROJECT/locations/global/workspaces/$ANTHROPIC_GOOGLE_CLOUD_WORKSPACE_ID/invoke/v1/deployment_runs/$DEPLOYMENT_RUN_ID" \
    -H 'anthropic-version: 2026-10-21' \
    -H 'anthropic-beta: managed-agents-2026-04-01' \
    -H "Authorization: Bearer $(gcloud auth application-default print-access-token)"
```