---
title: Get Eligibility List
url: https://platform.claude.com/docs/en/api/beta/user_profiles/eligibility_lists/retrieve
---

# Get Eligibility List

**GET** `/v1/user_profiles/eligibility_lists/{eligibility_list_id}`

Read one version of an eligibility list. Only platforms that Anthropic has approved to use this endpoint can call it.

## Path parameters

- `eligibility_list_id: string`

  The ID of the version to read (`elst_...`).

## Headers

- `"anthropic-version": optional string`

  The version of the Claude API you want to use.

  Read more about [versioning and our version history](https://platform.claude.com/docs/en/api/versioning?sdk=http).

- `"anthropic-beta": optional array of AnthropicBeta`

  This endpoint is in beta, so every request must include `platform-efs-attestation-2026-11-05` in this header, even though the header's type is marked optional.

  - `string`

  - `"computer-use-2024-10-22"`

  - `"computer-use-2025-01-24"`

  - `"output-128k-2025-02-19"`

  - `"mcp-client-2025-04-04"`

  - `"mcp-client-2025-11-20"`

  - `"dev-full-thinking-2025-05-14"`

  - `"interleaved-thinking-2025-05-14"`

  - `"code-execution-2025-05-22"`

  - `"context-1m-2025-08-07"`

  - `"context-management-2025-06-27"`

  - `"model-context-window-exceeded-2025-08-26"`

  - `"fast-mode-2026-02-01"`

  - `"output-300k-2026-03-24"`

  - `"user-profiles-2026-03-24"`

  - `"user-profiles-2026-08-18"`

  - `"user-profiles-2026-09-04"`

  - `"advisor-tool-2026-03-01"`

  - `"managed-agents-2026-04-01"`

  - `"dreaming-2026-04-21"`

  - `"thinking-token-count-2026-05-13"`

  - `"server-side-fallback-2026-06-01"`

  - `"server-side-fallback-2026-07-01"`

  - `"fallback-credit-2026-06-01"`

  - `"fallback-credit-2026-07-01"`

  - `"agent-memory-2026-07-22"`

  - `"mid-conversation-tool-changes-2026-07-01"`

  - `"compact-2026-01-12"`

  - `"computer-use-2025-11-24"`

  - `"mcp-tunnels-2026-06-22"`

  - `"structured-outputs-2025-11-13"`

  - `"task-budgets-2026-03-13"`

  - `"thinking-display-updates-2026-08-18"`

  - `"mid-conversation-output-config-2026-07-01"`

  - `"thinking-binding-controls-2026-08-01"`

  - `"mid-conversation-system-clear-at-2026-08-21"`

  - `"compact-2026-09-04"`

  - `"inline-tools-2026-09-15"`

  - `"mcp-client-2026-09-15"`

  - `"ce-plugins-2026-09-01"`

  - `"spend-limit-reads-2026-09-26"`

  - `"telemetry-destinations-2026-08-11"`

  - `"webhooks-2026-10-07"`

  - `"admin-user-sign-out-2026-10-08"`

  - `"message-threads-2026-08-12"`

  - `"analytics-usage-cost-2026-08-24"`

  - `"experimental-claude-tag-2026-10-21"`

  - `"admin-ip-allowlist-2026-10-22"`

  - `"ce-claude-code-managed-settings-2026-10-06"`

  - `"ce-connectors-2026-09-16"`

  - `"ce-project-tags-2026-10-09"`

  - `"efs-2026-10-01"`

  - `"google-managed-data-controls-2026-09-01"`

  - `"mcp-client-2026-11-21"`

  - `"platform-efs-attestation-2026-11-05"`

  - `"resumption-2026-10-08"`

  - `"thinking-display-titles-2026-12-01"`

  - `"user-profiles-billing-2026-10-01"`

- `"anthropic-workspace-id": optional string`

  Optional header to select the Workspace for this request. The value is a Workspace ID (for example, `wrkspc_011CZkZaBF1tNoB5wlCeusgy`).

  Needed only for credentials that can act on more than one Workspace. A credential that belongs to a specific Workspace may omit the header; if the header is sent, its value must match that Workspace.
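
The header rules above can be sketched as a small wrapper that always sends the beta flag and adds `anthropic-workspace-id` only when a Workspace ID is given. The function name `get_eligibility_list` and its arguments are hypothetical; the URL, version, and bearer authentication follow this page's first example.

```bash
# Hypothetical helper: get_eligibility_list <eligibility_list_id> [workspace_id]
get_eligibility_list() {
  local list_id="$1" workspace_id="${2:-}"

  # Headers sent on every request; the beta flag is required for this endpoint.
  set -- \
    -H 'anthropic-version: 2026-10-21' \
    -H 'anthropic-beta: platform-efs-attestation-2026-11-05' \
    -H "Authorization: Bearer $ANTHROPIC_API_KEY"

  # Select a Workspace only when the caller passed one.
  if [ -n "$workspace_id" ]; then
    set -- "$@" -H "anthropic-workspace-id: $workspace_id"
  fi

  curl "https://api.anthropic.com/v1/user_profiles/eligibility_lists/$list_id" "$@"
}
```

A credential tied to one Workspace could call `get_eligibility_list "$ELIGIBILITY_LIST_ID"`, while a credential that can act on several Workspaces would pass the Workspace ID as the second argument.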

## Returns

- `BetaEligibilityList object`

  One version of an eligibility list: the organizations that Anthropic has determined meet the definition in one of its policies. Each version is complete, is one file, and never changes.

  - `type: "eligibility_list"`

    Object type. Always `eligibility_list`.

  - `id: string`

    Unique identifier for this version, prefixed `elst_`. Each version of a list has its own ID.

  - `created_at: string`

    When Anthropic published this version, in RFC 3339 format.

    format: date-time

  - `file: BetaEligibilityListFile`

    The length and hash of this version's file, for verifying a downloaded copy.

    - `sha256: string`

      The SHA-256 hash of the file's bytes, as 64 lowercase hexadecimal characters.

    - `size_bytes: number`

      The file's length in bytes.

      format: int32

  - `policy: string`

    The policy attestation key that names this version's list.
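
One way to use the `file` fields is to compare them against a copy already on disk. This is a minimal sketch: the function name `verify_eligibility_file` is hypothetical, and it assumes GNU `sha256sum` is available (on macOS, `shasum -a 256` prints the same digest).

```bash
# Hypothetical helper: verify_eligibility_file <path> <size_bytes> <sha256>
# Returns 0 when both the length and the hash match, 1 otherwise.
verify_eligibility_file() {
  local path="$1" expected_size="$2" expected_sha256="$3"
  local size sha256

  # Compare the length first; it catches truncated copies with a clearer message.
  size=$(wc -c < "$path" | tr -d ' ')
  if [ "$size" != "$expected_size" ]; then
    echo "size mismatch: expected $expected_size bytes, got $size" >&2
    return 1
  fi

  # Assumes sha256sum, which prints lowercase hex like the API's sha256 field.
  sha256=$(sha256sum < "$path" | cut -d ' ' -f 1)
  if [ "$sha256" != "$expected_sha256" ]; then
    echo "hash mismatch: expected $expected_sha256, got $sha256" >&2
    return 1
  fi
}
```

If `jq` is installed, the two expected values can be read from a saved response with `jq -r '.file.size_bytes'` and `jq -r '.file.sha256'`. Because a version never changes, the same values stay valid for that `id`.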

## Errors

In addition to the codes listed here, any method can return the general [HTTP errors](https://platform.claude.com/docs/en/api/errors?sdk=http).

Each code below is the value of `error.details.error_code` in the response body.

- `eligibility_list_not_found` (HTTP status 404)

  The organization cannot read any eligibility list version with this ID.

- `authorization_check_unavailable` (HTTP status 503)

  One of the organization's approvals from Anthropic could not be read at the time of the request, so the request had no effect. Retry the request; if the response includes a `Retry-After` header, wait for that delay first.
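
A client might handle these two codes by retrying only `authorization_check_unavailable` and returning everything else to the caller. In this sketch, the function name `get_eligibility_list_with_retry`, the three-attempt limit, and the two-second fallback delay are assumptions. It also assumes `Retry-After` is a number of seconds, and it matches the error code with a plain text search rather than a JSON parser.

```bash
# Hypothetical helper: get_eligibility_list_with_retry <eligibility_list_id>
# Prints the last response body; returns 0 only on HTTP 200.
get_eligibility_list_with_retry() {
  local list_id="$1" attempt=1 http_status delay headers body
  local max_attempts=3 fallback_delay=2 # Assumed values; tune as needed.
  headers=$(mktemp)
  body=$(mktemp)

  while :; do
    # Save headers and body to files; print only the status code.
    http_status=$(curl -sS -D "$headers" -o "$body" -w '%{http_code}' \
      "https://api.anthropic.com/v1/user_profiles/eligibility_lists/$list_id" \
      -H 'anthropic-version: 2026-10-21' \
      -H 'anthropic-beta: platform-efs-attestation-2026-11-05' \
      -H "Authorization: Bearer $ANTHROPIC_API_KEY") || http_status=000

    # Stop on any other outcome, or when no attempts remain.
    if [ "$http_status" != 503 ] ||
      ! grep -q 'authorization_check_unavailable' "$body" ||
      [ "$attempt" -ge "$max_attempts" ]; then
      break
    fi

    # Read Retry-After case-insensitively; fall back if missing or not an integer.
    delay=$(tr -d '\r' < "$headers" | awk 'tolower($1) == "retry-after:" { print $2 }')
    case "$delay" in
      '' | *[!0-9]*) delay="$fallback_delay" ;;
    esac

    sleep "$delay"
    attempt=$((attempt + 1))
  done

  cat "$body"
  rm -f "$headers" "$body"
  [ "$http_status" = 200 ]
}
```

A 404 with `eligibility_list_not_found` ends the loop on the first attempt, since this page asks for a retry only on the 503 code.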

## Example

```bash
# Set ELIGIBILITY_LIST_ID to the version's ID (elst_...) before running.
curl "https://api.anthropic.com/v1/user_profiles/eligibility_lists/$ELIGIBILITY_LIST_ID" \
    -H 'anthropic-version: 2026-10-21' \
    -H 'anthropic-beta: platform-efs-attestation-2026-11-05' \
    -H "Authorization: Bearer $ANTHROPIC_API_KEY"
```

### Response (200)

```json
{
  "id": "elst_011CZkZEw1jJdr7oATSiWoB2",
  "created_at": "2026-11-20T17:00:00Z",
  "file": {
    "sha256": "9f86d081884c7d659a2feaa0c55ad015a3bf4f1b2b0b822cd15d6c15b0f00a08",
    "size_bytes": 5641440
  },
  "policy": "efs_edc_20261119",
  "type": "eligibility_list"
}
```

## Example (Claude Platform on AWS)

```bash
# Signs the request with AWS Signature Version 4 (--aws-sigv4 needs curl 7.75.0 or later).
curl "https://aws-external-anthropic.$AWS_REGION.api.aws/v1/user_profiles/eligibility_lists/$ELIGIBILITY_LIST_ID" \
    -H 'anthropic-version: 2026-10-21' \
    -H 'anthropic-beta: platform-efs-attestation-2026-11-05' \
    --aws-sigv4 "aws:amz:$AWS_REGION:aws-external-anthropic" \
    --user "$AWS_ACCESS_KEY_ID:$AWS_SECRET_ACCESS_KEY" \
    -H "x-amz-security-token: $AWS_SESSION_TOKEN" \
    -H "anthropic-workspace-id: $ANTHROPIC_AWS_WORKSPACE_ID"
```

## Example (Google Cloud, Anthropic managed)

```bash
# Authenticates with an access token from Application Default Credentials.
curl "https://claude.googleapis.com/v1/projects/$ANTHROPIC_GOOGLE_CLOUD_PROJECT/locations/global/claudeOrganization/invoke/v1/user_profiles/eligibility_lists/$ELIGIBILITY_LIST_ID" \
    -H 'anthropic-version: 2026-10-21' \
    -H 'anthropic-beta: platform-efs-attestation-2026-11-05' \
    -H "Authorization: Bearer $(gcloud auth application-default print-access-token)"
```