---
title: Get Environment
url: https://platform.claude.com/docs/en/api/beta/environments/retrieve
---

# Get Environment

**GET** `/v1/environments/{environment_id}`

Retrieve a specific environment by ID.

## Path parameters

- `environment_id: string`

  ID of the environment to retrieve (for example, `env_011CZkZ9X2dpNyB7HsEFoRfW`).

## Headers

- `"anthropic-version": optional string`

  The version of the Claude API you want to use.

  For details and the version history, see [API versioning](https://platform.claude.com/docs/en/api/versioning?sdk=http).

- `"anthropic-beta": optional array of AnthropicBeta`

  Optional header that specifies one or more beta versions to use.

  - `string`

  - `"computer-use-2024-10-22"`

  - `"computer-use-2025-01-24"`

  - `"output-128k-2025-02-19"`

  - `"mcp-client-2025-04-04"`

  - `"mcp-client-2025-11-20"`

  - `"dev-full-thinking-2025-05-14"`

  - `"interleaved-thinking-2025-05-14"`

  - `"code-execution-2025-05-22"`

  - `"context-1m-2025-08-07"`

  - `"context-management-2025-06-27"`

  - `"model-context-window-exceeded-2025-08-26"`

  - `"fast-mode-2026-02-01"`

  - `"output-300k-2026-03-24"`

  - `"user-profiles-2026-03-24"`

  - `"user-profiles-2026-08-18"`

  - `"user-profiles-2026-09-04"`

  - `"advisor-tool-2026-03-01"`

  - `"managed-agents-2026-04-01"`

  - `"dreaming-2026-04-21"`

  - `"thinking-token-count-2026-05-13"`

  - `"server-side-fallback-2026-06-01"`

  - `"server-side-fallback-2026-07-01"`

  - `"fallback-credit-2026-06-01"`

  - `"fallback-credit-2026-07-01"`

  - `"agent-memory-2026-07-22"`

  - `"mid-conversation-tool-changes-2026-07-01"`

  - `"compact-2026-01-12"`

  - `"computer-use-2025-11-24"`

  - `"mcp-tunnels-2026-06-22"`

  - `"structured-outputs-2025-11-13"`

  - `"task-budgets-2026-03-13"`

  - `"thinking-display-updates-2026-08-18"`

  - `"mid-conversation-output-config-2026-07-01"`

  - `"thinking-binding-controls-2026-08-01"`

  - `"mid-conversation-system-clear-at-2026-08-21"`

  - `"compact-2026-09-04"`

  - `"inline-tools-2026-09-15"`

  - `"mcp-client-2026-09-15"`

  - `"ce-plugins-2026-09-01"`

  - `"spend-limit-reads-2026-09-26"`

  - `"telemetry-destinations-2026-08-11"`

  - `"webhooks-2026-10-07"`

  - `"admin-user-sign-out-2026-10-08"`

  - `"message-threads-2026-08-12"`

  - `"analytics-usage-cost-2026-08-24"`

  - `"experimental-claude-tag-2026-10-21"`

  - `"admin-ip-allowlist-2026-10-22"`

  - `"ce-claude-code-managed-settings-2026-10-06"`

  - `"ce-connectors-2026-09-16"`

  - `"ce-project-tags-2026-10-09"`

  - `"efs-2026-10-01"`

  - `"google-managed-data-controls-2026-09-01"`

  - `"mcp-client-2026-11-21"`

  - `"platform-efs-attestation-2026-11-05"`

  - `"resumption-2026-10-08"`

  - `"thinking-display-titles-2026-12-01"`

  - `"user-profiles-billing-2026-10-01"`

- `"anthropic-workspace-id": optional string`

  Optional header to select the Workspace for this request. The value is a Workspace ID (for example, `wrkspc_011CZkZaBF1tNoB5wlCeusgy`).

  Only needed for credentials that can act on more than one Workspace. A credential that belongs to a specific Workspace may omit it; if sent, it must match that Workspace.
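
The headers above can be assembled in one place. This is a minimal sketch: the function name `get_environment` and the variable `ANTHROPIC_WORKSPACE_ID` are hypothetical, and it assumes that several beta names can be sent as one comma-separated `anthropic-beta` value. The version and authorization headers follow this page's curl example.

```bash
# Hypothetical helper. Usage: get_environment ENVIRONMENT_ID BETA [BETA...]
get_environment() {
  local environment_id="$1"
  shift

  # Assumption: multiple beta names are joined with commas in a single header.
  local betas
  betas=$(IFS=,; printf '%s' "$*")

  # Reuse the positional parameters as the list of curl header arguments.
  set -- \
    -H 'anthropic-version: 2026-10-21' \
    -H "anthropic-beta: $betas" \
    -H "Authorization: Bearer $ANTHROPIC_API_KEY"

  # Send the Workspace header only when the (hypothetical) variable is non-empty.
  if [ -n "${ANTHROPIC_WORKSPACE_ID:-}" ]; then
    set -- "$@" -H "anthropic-workspace-id: $ANTHROPIC_WORKSPACE_ID"
  fi

  curl -sS "https://api.anthropic.com/v1/environments/$environment_id" "$@"
}
```

For example, `get_environment "$ENVIRONMENT_ID" managed-agents-2026-04-01` sends one beta name. Leaving `ANTHROPIC_WORKSPACE_ID` unset suits a credential that belongs to a single Workspace.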

## Returns

- `BetaEnvironment object`

  Unified Environment resource for both cloud and self-hosted environments.

  - `type: "environment"`

    The object type (always `environment`).

    default: environment

  - `id: string`

    Environment identifier (e.g., `env_...`).

  - `archived_at: string or null`

    RFC 3339 timestamp of when the environment was archived, or `null` if it is not archived.

  - `config: BetaCloudConfig or BetaSelfHostedConfig`

    Environment configuration (either Anthropic Cloud or self-hosted).

    - `BetaCloudConfig object`

      `cloud` environment configuration.

      - `type: "cloud"`

        Environment type.

      - `networking: BetaUnrestrictedNetwork or BetaLimitedNetwork`

        Network configuration policy.

        - `BetaUnrestrictedNetwork object`

          Unrestricted network access.

          - `type: "unrestricted"`

            Network policy type.

        - `BetaLimitedNetwork object`

          Limited network access.

          - `type: "limited"`

            Network policy type.

          - `allow_mcp_servers: boolean`

            When `true`, permits outbound access to the MCP server endpoints configured on the agent, in addition to the hosts listed in `allowed_hosts`.

          - `allow_package_managers: boolean`

            When `true`, permits outbound access to public package registries (PyPI, npm, etc.), in addition to the hosts listed in `allowed_hosts`.

          - `allowed_hosts: array of string`

            Domains the container can reach.

      - `packages: BetaPackages`

        Package manager configuration.

        - `type: optional "packages"`

          Package configuration type.

          default: packages

        - `apt: array of string`

          Ubuntu/Debian packages to install.

        - `cargo: array of string`

          Rust packages to install.

        - `gem: array of string`

          Ruby packages to install.

        - `go: array of string`

          Go packages to install.

        - `npm: array of string`

          Node.js packages to install.

        - `pip: array of string`

          Python packages to install.

    - `BetaSelfHostedConfig object`

      Configuration for self-hosted environments.

      - `type: "self_hosted"`

        Environment type.

  - `created_at: string`

    RFC 3339 timestamp of when the environment was created.

  - `description: string or null`

    User-provided description of the environment, or `null` when unset.

  - `metadata: map[string]`

    User-provided metadata key-value pairs.

  - `name: string`

    Human-readable name of the environment.

  - `updated_at: string`

    RFC 3339 timestamp of when the environment was last updated.

  - `scope: optional "organization" or "account"`

    The visibility scope of this environment. `organization` means visible to all accounts; `account` means visible only to the owning account.

    - `"organization"`

    - `"account"`
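
Both `config` and `config.networking` are unions distinguished by their `type` field, so a client can check `type` before reading variant-specific fields. The sketch below is one way to do that, assuming `jq` is installed; the function name `describe_network` and its output wording are hypothetical.

```bash
# Hypothetical helper: reads a BetaEnvironment JSON object on stdin and
# prints a one-line summary of its network policy. Assumes jq is installed.
describe_network() {
  jq -r '
    .config as $c
    | if $c.type == "self_hosted" then
        # BetaSelfHostedConfig documents no networking field.
        "self_hosted: no network policy reported"
      elif $c.networking.type == "unrestricted" then
        "cloud: unrestricted"
      elif $c.networking.type == "limited" then
        # The two boolean flags widen access beyond allowed_hosts.
        "cloud: limited to " + (
          $c.networking.allowed_hosts
          + (if $c.networking.allow_package_managers then ["package registries"] else [] end)
          + (if $c.networking.allow_mcp_servers then ["MCP servers"] else [] end)
          | if length == 0 then "no hosts" else join(", ") end
        )
      else
        # Fallback for any variant not listed on this page.
        "unrecognized configuration"
      end
  '
}
```

With a response saved to a file (the name `environment.json` is arbitrary), run `describe_network < environment.json`. The final branch keeps the script from misreading a variant it does not know about.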

## Errors

Any method can also return the general [HTTP errors](https://platform.claude.com/docs/en/api/errors?sdk=http).

Each code below is the value of `error.details.error_code` in the response body.

- `claude_code_key_creator_not_member` (HTTP status 400)

  The API key belongs to the Claude Code workspace, and the user who created it is no longer a member of the organization or of that workspace.

- `organization_on_hold` (HTTP status 400)

  Anthropic has disabled the organization for trust and safety reasons. An organization disabled for any other reason, such as billing, does not get this code. `appeal_url`, when present, is where the organization can appeal.
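
Both codes share HTTP status 400, so a client needs `error.details.error_code` to tell them apart. This is a minimal sketch, assuming `jq` is installed. The function name `explain_error` and the messages are hypothetical.

```bash
# Hypothetical helper: reads an error response body on stdin and prints a hint.
explain_error() {
  local body code
  body=$(cat)

  # "// empty" yields an empty string when the body has no error_code.
  code=$(printf '%s' "$body" | jq -r '.error.details.error_code // empty')

  case "$code" in
    claude_code_key_creator_not_member)
      echo "Key creator is no longer a member of the organization or workspace."
      ;;
    organization_on_hold)
      echo "Organization is on hold."
      ;;
    *)
      # No code listed on this page: treat it as a general HTTP error.
      echo "General HTTP error."
      ;;
  esac
}
```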

## Example

```bash
# Requires ENVIRONMENT_ID and ANTHROPIC_API_KEY to be set.
curl "https://api.anthropic.com/v1/environments/$ENVIRONMENT_ID" \
    -H 'anthropic-version: 2026-10-21' \
    -H 'anthropic-beta: managed-agents-2026-04-01' \
    -H "Authorization: Bearer $ANTHROPIC_API_KEY"
```

### Response (200)

```json
{
  "id": "env_011CZkZ9X2dpNyB7HsEFoRfW",
  "archived_at": null,
  "config": {
    "networking": {
      "allow_mcp_servers": false,
      "allow_package_managers": true,
      "allowed_hosts": [
        "api.example.com"
      ],
      "type": "limited"
    },
    "packages": {
      "apt": [],
      "cargo": [],
      "gem": [],
      "go": [],
      "npm": [],
      "pip": [
        "pandas",
        "numpy"
      ],
      "type": "packages"
    },
    "type": "cloud"
  },
  "created_at": "2026-03-15T10:00:00Z",
  "description": "Python environment with data-analysis packages.",
  "metadata": {},
  "name": "python-data-analysis",
  "type": "environment",
  "updated_at": "2026-03-15T10:00:00Z",
  "scope": "organization"
}
```
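
A response like the one above can be queried for its archive state and configured packages. This is a minimal sketch, assuming `jq` is installed; the function names `is_active` and `list_packages` are hypothetical.

```bash
# Hypothetical helper: succeeds (exit 0) when archived_at is null.
# jq -e exits non-zero when the last output is false or null.
is_active() {
  jq -e '.archived_at == null' > /dev/null
}

# Hypothetical helper: prints one "manager package" line per configured package.
list_packages() {
  jq -r '
    # Self-hosted environments have no packages object, so default to {}.
    .config.packages // {}
    | to_entries[]
    # Keep only the array fields; this skips the "type" string.
    | select(.value | type == "array")
    | .key as $manager
    | .value[]
    | "\($manager) \(.)"
  '
}
```

For the response above, `is_active` succeeds and `list_packages` prints `pip pandas` and `pip numpy`, because the other package arrays are empty.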

## Example (Claude Platform on AWS)

```bash
# --aws-sigv4 (AWS Signature Version 4 signing) requires curl 7.75.0 or later.
curl "https://aws-external-anthropic.$AWS_REGION.api.aws/v1/environments/$ENVIRONMENT_ID" \
    -H 'anthropic-version: 2026-10-21' \
    -H 'anthropic-beta: managed-agents-2026-04-01' \
    --aws-sigv4 "aws:amz:$AWS_REGION:aws-external-anthropic" \
    --user "$AWS_ACCESS_KEY_ID:$AWS_SECRET_ACCESS_KEY" \
    -H "x-amz-security-token: $AWS_SESSION_TOKEN" \
    -H "anthropic-workspace-id: $ANTHROPIC_AWS_WORKSPACE_ID"
```
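
AWS issues a session token only with temporary credentials, so a script may not always have one to send. The sketch below wraps the same request and adds `x-amz-security-token` only when a token is set. The function name `get_environment_aws` is hypothetical, and it is an assumption that this endpoint also accepts long-term access keys without a token.

```bash
# Hypothetical helper. Usage: get_environment_aws ENVIRONMENT_ID
get_environment_aws() {
  local environment_id="$1"

  # Reuse the positional parameters as the list of curl arguments.
  set -- \
    -H 'anthropic-version: 2026-10-21' \
    -H 'anthropic-beta: managed-agents-2026-04-01' \
    --aws-sigv4 "aws:amz:$AWS_REGION:aws-external-anthropic" \
    --user "$AWS_ACCESS_KEY_ID:$AWS_SECRET_ACCESS_KEY" \
    -H "anthropic-workspace-id: $ANTHROPIC_AWS_WORKSPACE_ID"

  # Assumption: the token header can be omitted for long-term access keys.
  if [ -n "${AWS_SESSION_TOKEN:-}" ]; then
    set -- "$@" -H "x-amz-security-token: $AWS_SESSION_TOKEN"
  fi

  curl -sS "https://aws-external-anthropic.$AWS_REGION.api.aws/v1/environments/$environment_id" "$@"
}
```

`AWS_REGION` appears in both the hostname and the signing scope, so reading it from one variable keeps the two consistent.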

## Example (Google Cloud, Anthropic managed)

```bash
# Authenticates with an access token from gcloud Application Default Credentials.
curl "https://claude.googleapis.com/v1/projects/$ANTHROPIC_GOOGLE_CLOUD_PROJECT/locations/global/workspaces/$ANTHROPIC_GOOGLE_CLOUD_WORKSPACE_ID/invoke/v1/environments/$ENVIRONMENT_ID" \
    -H 'anthropic-version: 2026-10-21' \
    -H 'anthropic-beta: managed-agents-2026-04-01' \
    -H "Authorization: Bearer $(gcloud auth application-default print-access-token)"
```
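
The three curl examples share the path `/v1/environments/{environment_id}` and differ in base URL and authentication. A minimal sketch that selects the URL for each platform follows; the function name `environment_url` and the labels `anthropic`, `aws`, and `gcp` are hypothetical, while the base URLs come from the curl examples.

```bash
# Hypothetical helper. Usage: environment_url PLATFORM ENVIRONMENT_ID
# The PLATFORM labels (anthropic, aws, gcp) are illustrative, not API values.
environment_url() {
  local platform="$1" environment_id="$2" base

  case "$platform" in
    anthropic)
      base="https://api.anthropic.com"
      ;;
    aws)
      # The region is part of the hostname.
      base="https://aws-external-anthropic.$AWS_REGION.api.aws"
      ;;
    gcp)
      # The project and Workspace are part of the path.
      base="https://claude.googleapis.com/v1/projects/$ANTHROPIC_GOOGLE_CLOUD_PROJECT"
      base="$base/locations/global/workspaces/$ANTHROPIC_GOOGLE_CLOUD_WORKSPACE_ID/invoke"
      ;;
    *)
      echo "unknown platform: $platform" >&2
      return 1
      ;;
  esac

  printf '%s/v1/environments/%s\n' "$base" "$environment_id"
}
```

The function builds only the URL; each platform still needs its own authentication options.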