---
title: Get External Key
url: https://platform.claude.com/docs/en/api/beta/organization/external_keys/retrieve
---

# Get External Key

**GET** `/v1/organizations/external_keys/{external_key_id}`

Retrieve a single external key config in the caller's organization by ID.

## Path parameters

- `external_key_id: string`

  ID of the external key config to retrieve.

  maxLength: 2048
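
A client can catch malformed IDs before sending a request. The following is a minimal sketch, assuming the path parameter accepts the same two formats documented for the returned `id` field (an `ekey_` tagged ID or an AWS KMS key ARN). The function name `check_external_key_id` and its output labels are hypothetical, not part of the API.

```bash
# Hypothetical helper: print the kind of ID given, or fail if it looks invalid.
# Assumption: the path parameter accepts the same formats as the returned `id`.
check_external_key_id() {
  id=$1
  # Enforce the documented maxLength of 2048.
  if [ "${#id}" -gt 2048 ]; then
    echo "external_key_id exceeds 2048 characters" >&2
    return 1
  fi
  case "$id" in
    ekey_?*) echo "tagged" ;;   # tagged ID prefixed ekey_
    arn:*:kms:*) echo "arn" ;;  # AWS KMS key ARN (Claude Platform on AWS)
    *)
      echo "unrecognized external_key_id format" >&2
      return 1
      ;;
  esac
}

check_external_key_id "ekey_01SDCCSbTxrXDpWc1phhtcfK"  # prints: tagged
```

This check only screens the shape of the ID; whether the config exists is still decided by the server.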

## Headers

- `"anthropic-version": optional string`

  The version of the Claude API you want to use.

  Read more about [versioning and our version history](https://platform.claude.com/docs/en/api/versioning?sdk=http).

## Returns

- `BetaExternalKey object`

  Customer-managed encryption key (CMEK) external key config belonging to the caller's organization.

  Configs are organization-scoped. Workspaces attach to a config; once any
  workspace references it, the provider fields become effectively immutable,
  because existing encrypted data needs the config for decryption.

  - `type: "external_key"`

    default: external_key

  - `id: string`

    Identifier of the external key config: a tagged ID prefixed `ekey_`, or, on Claude Platform on AWS, an AWS KMS key's ARN.

  - `attachment: BetaExternalKeyAttachedAttachment or BetaExternalKeyUnattachedAttachment`

    Whether any workspace uses this config to encrypt its data. Live and archived workspaces count (an archived workspace's data remains encrypted under the config); deleted workspaces do not. The encryption path uses only an `attached` config; an `unattached` config is inert and can be deleted.

    - `BetaExternalKeyAttachedAttachment object`

      - `type: "attached"`

        default: attached

    - `BetaExternalKeyUnattachedAttachment object`

      - `type: "unattached"`

        default: unattached

  - `created_at: string`

    format: date-time

  - `display_name: string or null`

    Human-friendly display name. Null if none was set.

  - `geo: string`

    Data residency geo. Selects the region this key is used in.

  - `provider_config: BetaAWSExternalKeyConfig or BetaGCPExternalKeyConfig or BetaAzureExternalKeyConfig`

    The KMS provider and the details used to locate the key and authenticate to it.

    - `BetaAWSExternalKeyConfig object`

      - `type: "aws"`

      - `kms_arn: string`

        Full ARN of the AWS KMS key. On Claude Platform on AWS, alias ARNs are rejected, and your organization's own key must be a single-Region key.

        maxLength: 2048

      - `region: optional string or null`

        AWS region. Derived from `kms_arn` if omitted.

      - `role_arn: optional string or null`

        **Deprecated**: Leave this field out.

        IAM role ARN. This field is ignored.

    - `BetaGCPExternalKeyConfig object`

      - `type: "gcp"`

      - `key_name: string`

        Full resource name of the Cloud KMS key.

    - `BetaAzureExternalKeyConfig object`

      - `type: "azure"`

      - `key_name: string`

        Name of the key within the vault.

      - `tenant_id: string`

        Azure AD tenant ID.

      - `vault_uri: string`

        Key Vault data-plane URI: `https://{vault-name}.vault.azure.net` or `https://{hsm-name}.managedhsm.azure.net`.

      - `client_id: optional string or null`

        Azure AD application (client) ID. Omit it to use Anthropic's multitenant app. Provide it only when using a single-tenant app registration in the customer's directory.

  - `updated_at: string`

    format: date-time

  - `user_profile_id: string or null`

    ID of the user profile the key is bound to, or null if the key is not bound to one. A bound key can only be attached to a workspace that has the same user profile. An unbound key can only be attached to a workspace that has no user profile.
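
Several field rules above can be mirrored on the client side: deriving `region` from `kms_arn`, spotting alias ARNs, and checking the user profile constraint. The sketch below is one way to do so, assuming the standard ARN layout (`arn:partition:service:region:account:resource`) and using an empty string to stand in for null. All function names are hypothetical, and the server's own logic may differ.

```bash
# Hypothetical helpers that mirror the field rules; not the server's logic.
# Assumption: an empty string represents a null or omitted field.

# Usage: aws_key_region KMS_ARN [REGION]
# Print REGION if given, otherwise the fourth colon-separated ARN field.
aws_key_region() {
  if [ -n "${2:-}" ]; then
    printf '%s\n' "$2"
  else
    printf '%s\n' "$1" | cut -d: -f4
  fi
}

# Usage: is_alias_arn KMS_ARN
# Succeed if the resource field starts with "alias/" rather than "key/".
is_alias_arn() {
  case "$(printf '%s\n' "$1" | cut -d: -f6)" in
    alias/*) return 0 ;;
    *) return 1 ;;
  esac
}

# Usage: profiles_match KEY_PROFILE_ID WORKSPACE_PROFILE_ID
# Succeed if both IDs are equal, which includes both being empty.
profiles_match() {
  [ "$1" = "$2" ]
}

aws_key_region "arn:aws:kms:us-east-1:111122223333:key/abcd1234-5678-90ab-cdef-000011112222"
# prints: us-east-1
```

Both user profile rules reduce to a single equality test: a bound key needs the same profile, and an unbound key needs no profile. A match is a necessary condition for attaching, not a guarantee that the attach will succeed.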

## Example

```bash
# Requires EXTERNAL_KEY_ID and ANTHROPIC_API_KEY to be set.
curl "https://api.anthropic.com/v1/organizations/external_keys/$EXTERNAL_KEY_ID" \
    -H 'anthropic-version: 2026-10-21' \
    -H "Authorization: Bearer $ANTHROPIC_API_KEY"
```
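
By default, curl exits with status 0 even when the server returns an HTTP error, so scripts may want to fail explicitly. The following minimal sketch wraps the same request; the function name `get_external_key` is hypothetical, and the URL and headers are copied from the example above.

```bash
# Hypothetical wrapper: print the config JSON, or return non-zero on failure.
get_external_key() {
  if [ -z "${1:-}" ] || [ -z "${ANTHROPIC_API_KEY:-}" ]; then
    echo "usage: ANTHROPIC_API_KEY=... get_external_key EXTERNAL_KEY_ID" >&2
    return 2
  fi
  # --fail makes curl exit non-zero on HTTP status 400 or above.
  # --silent --show-error hides the progress meter but keeps error messages.
  curl --silent --show-error --fail \
    "https://api.anthropic.com/v1/organizations/external_keys/$1" \
    -H 'anthropic-version: 2026-10-21' \
    -H "Authorization: Bearer $ANTHROPIC_API_KEY"
}
```

A script can then branch on the result, for example `config=$(get_external_key "$EXTERNAL_KEY_ID") || exit 1`.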

### Response (200)

```json
{
  "id": "ekey_01SDCCSbTxrXDpWc1phhtcfK",
  "attachment": {
    "type": "attached"
  },
  "created_at": "2024-10-30T23:58:27.427722Z",
  "display_name": "prod-us-key",
  "geo": "us",
  "provider_config": {
    "kms_arn": "arn:aws:kms:us-east-1:111122223333:key/abcd1234-5678-90ab-cdef-000011112222",
    "type": "aws",
    "region": "us-east-1",
    "role_arn": "arn:aws:iam::111122223333:role/anthropic-cmek"
  },
  "type": "external_key",
  "updated_at": "2024-10-30T23:58:27.427722Z",
  "user_profile_id": "uprof_01SDCCSbTxrXDpWc1phhtcfK"
}
```
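
A common reason to read this response is to check whether a config is still in use. The sketch below reads the response body from standard input and reports the attachment state, assuming the `attachment` object contains only its `type` field, as documented. The function name `describe_attachment` and its messages are hypothetical.

```bash
# Hypothetical helper: read the response JSON on stdin and describe its state.
# Assumption: `attachment` holds only the `type` field.
describe_attachment() {
  # Strip whitespace, then capture the value of attachment.type.
  state=$(tr -d ' \t\r\n' | sed -n 's/.*"attachment":{"type":"\([a-z]*\)"}.*/\1/p')
  case "$state" in
    attached) echo "in use" ;;
    unattached) echo "inert, can be deleted" ;;
    *)
      echo "could not read attachment state" >&2
      return 1
      ;;
  esac
}

printf '%s\n' '{"attachment": {"type": "attached"}, "geo": "us"}' | describe_attachment
# prints: in use
```

The `sed` pattern avoids extra dependencies but is brittle. Where `jq` is available, `jq -r '.attachment.type'` extracts the same value with a real JSON parser.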

## Example (Claude Platform on AWS)

```bash
# Signs the request with AWS Signature Version 4 using your AWS credentials.
curl "https://aws-external-anthropic.$AWS_REGION.api.aws/v1/organizations/external_keys/$EXTERNAL_KEY_ID" \
    -H 'anthropic-version: 2026-10-21' \
    --aws-sigv4 "aws:amz:$AWS_REGION:aws-external-anthropic" \
    --user "$AWS_ACCESS_KEY_ID:$AWS_SECRET_ACCESS_KEY" \
    -H "x-amz-security-token: $AWS_SESSION_TOKEN" \
    -H "anthropic-workspace-id: $ANTHROPIC_AWS_WORKSPACE_ID"
```

## Example (Google Cloud, Anthropic managed)

```bash
# Authenticates with an access token from Application Default Credentials.
curl "https://claude.googleapis.com/v1/projects/$ANTHROPIC_GOOGLE_CLOUD_PROJECT/locations/global/claudeOrganization/invoke/v1/organizations/external_keys/$EXTERNAL_KEY_ID" \
    -H 'anthropic-version: 2026-10-21' \
    -H "Authorization: Bearer $(gcloud auth application-default print-access-token)"
```
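
The three curl examples share the same endpoint path and differ in base URL and authentication. A script that targets more than one platform might build the URL as in this minimal sketch, which reuses the base URLs shown above. The function name `external_key_url` and the platform labels `anthropic`, `aws`, and `gcp` are hypothetical.

```bash
# Hypothetical helper: print the request URL for a platform label and key ID.
# Usage: external_key_url anthropic|aws|gcp EXTERNAL_KEY_ID
external_key_url() {
  case "$1" in
    anthropic) base="https://api.anthropic.com" ;;
    aws) base="https://aws-external-anthropic.${AWS_REGION}.api.aws" ;;
    gcp) base="https://claude.googleapis.com/v1/projects/${ANTHROPIC_GOOGLE_CLOUD_PROJECT}/locations/global/claudeOrganization/invoke" ;;
    *)
      echo "unknown platform: $1" >&2
      return 1
      ;;
  esac
  # Append the endpoint path shared by all three platforms.
  printf '%s/v1/organizations/external_keys/%s\n' "$base" "$2"
}

external_key_url anthropic "ekey_01SDCCSbTxrXDpWc1phhtcfK"
# prints: https://api.anthropic.com/v1/organizations/external_keys/ekey_01SDCCSbTxrXDpWc1phhtcfK
```

The helper covers only the URL; each platform still needs its own authentication options from the matching example.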