---
title: Get External Storage
url: https://platform.claude.com/docs/en/api/beta/organization/external_storage/retrieve
---

# Get External Storage

**GET** `/v1/organizations/external_storage/{external_storage_id}`

Get a single External Storage in the organization by its ID.

## Path parameters

- `external_storage_id: string`

  The External Storage ID, which starts with `estrg_`. On Claude Platform on AWS, storage whose `provider_config.type` is `aws` uses its bucket ARN as its ID instead: `arn:<partition>:s3:::<bucket_name>`, where `<partition>` is the AWS partition of the bucket's region.
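
The ARN form of the ID can be assembled from a bucket's region and name. The following is a minimal sketch: the `aws_storage_id` helper is hypothetical, and the mapping from region prefix to partition is an assumption that covers only the `aws`, `aws-cn`, and `aws-us-gov` partitions.

```bash
# Hypothetical helper: print the bucket ARN used as the External Storage ID.
# Usage: aws_storage_id REGION BUCKET_NAME
aws_storage_id() {
  local partition
  # Assumption: only these three partitions are handled, chosen by region prefix.
  case "$1" in
    cn-*)     partition=aws-cn ;;
    us-gov-*) partition=aws-us-gov ;;
    *)        partition=aws ;;
  esac
  # S3 bucket ARNs leave the region and account fields empty, hence ":::".
  printf 'arn:%s:s3:::%s\n' "$partition" "$2"
}

aws_storage_id us-east-1 acme-safety-retention
# prints arn:aws:s3:::acme-safety-retention
```

When a response is already at hand, its `id` is the value to reuse, so building the ARN by hand is only needed without one.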

## Headers

- `"anthropic-version": optional string`

  The version of the Claude API you want to use.

  Read more about [versioning and our version history](https://platform.claude.com/docs/en/api/versioning?sdk=http).

- `"anthropic-beta": array of AnthropicBeta`

  This endpoint is in beta: requests must send `efs-2026-10-01` in this header.

  - `string`

  - `"computer-use-2024-10-22"`

  - `"computer-use-2025-01-24"`

  - `"output-128k-2025-02-19"`

  - `"mcp-client-2025-04-04"`

  - `"mcp-client-2025-11-20"`

  - `"dev-full-thinking-2025-05-14"`

  - `"interleaved-thinking-2025-05-14"`

  - `"code-execution-2025-05-22"`

  - `"context-1m-2025-08-07"`

  - `"context-management-2025-06-27"`

  - `"model-context-window-exceeded-2025-08-26"`

  - `"fast-mode-2026-02-01"`

  - `"output-300k-2026-03-24"`

  - `"user-profiles-2026-03-24"`

  - `"user-profiles-2026-08-18"`

  - `"user-profiles-2026-09-04"`

  - `"advisor-tool-2026-03-01"`

  - `"managed-agents-2026-04-01"`

  - `"dreaming-2026-04-21"`

  - `"thinking-token-count-2026-05-13"`

  - `"server-side-fallback-2026-06-01"`

  - `"server-side-fallback-2026-07-01"`

  - `"fallback-credit-2026-06-01"`

  - `"fallback-credit-2026-07-01"`

  - `"agent-memory-2026-07-22"`

  - `"mid-conversation-tool-changes-2026-07-01"`

  - `"compact-2026-01-12"`

  - `"computer-use-2025-11-24"`

  - `"mcp-tunnels-2026-06-22"`

  - `"structured-outputs-2025-11-13"`

  - `"task-budgets-2026-03-13"`

  - `"thinking-display-updates-2026-08-18"`

  - `"mid-conversation-output-config-2026-07-01"`

  - `"thinking-binding-controls-2026-08-01"`

  - `"mid-conversation-system-clear-at-2026-08-21"`

  - `"compact-2026-09-04"`

  - `"inline-tools-2026-09-15"`

  - `"mcp-client-2026-09-15"`

  - `"ce-plugins-2026-09-01"`

  - `"spend-limit-reads-2026-09-26"`

  - `"telemetry-destinations-2026-08-11"`

  - `"webhooks-2026-10-07"`

  - `"admin-user-sign-out-2026-10-08"`

  - `"message-threads-2026-08-12"`

  - `"analytics-usage-cost-2026-08-24"`

  - `"experimental-claude-tag-2026-10-21"`

  - `"admin-ip-allowlist-2026-10-22"`

  - `"ce-claude-code-managed-settings-2026-10-06"`

  - `"ce-connectors-2026-09-16"`

  - `"ce-project-tags-2026-10-09"`

  - `"efs-2026-10-01"`

  - `"google-managed-data-controls-2026-09-01"`

  - `"mcp-client-2026-11-21"`

  - `"platform-efs-attestation-2026-11-05"`

  - `"resumption-2026-10-08"`

  - `"thinking-display-titles-2026-12-01"`

  - `"user-profiles-billing-2026-10-01"`

## Returns

- `BetaExternalStorage object`

  A storage bucket in the organization's own cloud account. Anthropic writes
  inference data to the bucket from each Workspace the storage is attached to.

  - `type: "external_storage"`

    default: external_storage

  - `id: string`

    The External Storage ID, which starts with `estrg_`. On Claude Platform on AWS, storage whose `provider_config.type` is `aws` uses its bucket ARN as its ID instead: `arn:<partition>:s3:::<bucket_name>`, where `<partition>` is the AWS partition of the bucket's region.

  - `created_at: string`

    format: date-time

  - `display_name: string or null`

    Human-friendly display name. Null if none was set.

  - `provider_config: BetaAWSExternalStorageConfig or BetaGCPExternalStorageConfig`

    - `BetaAWSExternalStorageConfig object`

      An Amazon S3 bucket.

      - `type: "aws"`

        default: aws

      - `account_id: string`

        12-digit ID of the AWS account that owns the bucket.

      - `bucket_name: string`

        The bucket's name, without `s3://`.

      - `region: string`

        The bucket's AWS region.

    - `BetaGCPExternalStorageConfig object`

      A Google Cloud Storage bucket.

      - `type: "gcp"`

        default: gcp

      - `bucket_name: string`

        The bucket's name, without `gs://`.

      - `project_number: string`

        Number of the Google Cloud project that holds the bucket.

      - `region: string`

        The bucket's Google Cloud region.

  - `setup_template_version: string or null`

    The version of Anthropic's setup template, identified at activation from the IAM role names this storage was found to use. Null if no version was recorded, for example for storage that isn't activated yet or isn't on S3.

  - `status: BetaPendingConfigurationExternalStorageStatus or BetaAvailableExternalStorageStatus or BetaActiveExternalStorageStatus or BetaDrainingExternalStorageStatus`

    - `BetaPendingConfigurationExternalStorageStatus object`

      The storage isn't verified yet.

      - `type: "pending_configuration"`

        default: pending_configuration

    - `BetaAvailableExternalStorageStatus object`

      The storage is verified, no Workspace has it attached, and Anthropic doesn't use
      the bucket.

      - `type: "available"`

        default: available

      - `healthy: boolean`

        Whether the bucket passed its latest recorded check. It can stay `true` after the bucket stops working, so don't use it for monitoring.

      - `last_checked_at: string`

        When the bucket's latest recorded check ran, in RFC 3339 format.

        format: date-time

    - `BetaActiveExternalStorageStatus object`

      At least one Workspace has the storage attached.

      - `type: "active"`

        default: active

      - `healthy: boolean`

        Whether the bucket passed its latest recorded check. It can stay `true` after the bucket stops working, so don't use it for monitoring.

      - `last_checked_at: string`

        When the bucket's latest recorded check ran, in RFC 3339 format.

        format: date-time

    - `BetaDrainingExternalStorageStatus object`

      No Workspace has the storage attached. A Workspace can attach it again, unless
      `removal_started` is true.

      - `type: "draining"`

        default: draining

      - `healthy: boolean`

        Whether the bucket passed its latest recorded check. It can stay `true` after the bucket stops working, so don't use it for monitoring.

      - `last_checked_at: string`

        When the bucket's latest recorded check ran, in RFC 3339 format.

        format: date-time

      - `removal_started: boolean`

        True once a delete has started removing this storage. Removal can't be undone: the storage can no longer be attached, and another delete finishes the removal.

        default: false

  - `updated_at: string`

    format: date-time

  - `user_profile_id: string or null`

    The ID of the user profile the storage is bound to, or null if it isn't bound to one.
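
The `status` object is a union keyed on `status.type`, so a client typically branches on that field first. A minimal sketch, assuming `status.type` and `status.removal_started` have already been extracted from the response; the `describe_status` helper and its messages are hypothetical.

```bash
# Hypothetical helper: summarize a status object.
# Usage: describe_status STATUS_TYPE [REMOVAL_STARTED]
describe_status() {
  case "$1" in
    pending_configuration) echo 'not verified yet' ;;
    available)             echo 'verified, not attached to any Workspace' ;;
    active)                echo 'attached to at least one Workspace' ;;
    draining)
      # removal_started exists only on draining and defaults to false.
      if [ "${2:-false}" = true ]; then
        echo 'removal started, cannot be attached'
      else
        echo 'detached, can be attached again'
      fi
      ;;
    *)
      # Assumption: treat any undocumented status type as an error.
      echo "unknown status: $1" >&2
      return 1
      ;;
  esac
}

describe_status draining true
# prints removal started, cannot be attached
```

The sketch ignores `healthy` on purpose, since that field can stay `true` after the bucket stops working.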

## Errors

Each code below is the value of `error.details.error_code` in the response body.

Any method can also return the general [HTTP errors](https://platform.claude.com/docs/en/api/errors?sdk=http).

- `invalid_storage_arn` (HTTP status 400)

  On Claude Platform on AWS, the External Storage ID in the request is neither a bucket ARN nor an `estrg_` ID, or it is the `estrg_` ID of AWS storage. Identify AWS storage by its bucket ARN, `arn:<partition>:s3:::<bucket_name>`, which responses return as its `id`.
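
The two conditions behind `invalid_storage_arn` can be approximated locally before sending a request. A minimal sketch, assuming the caller knows the storage's `provider_config.type`; the `check_storage_id` helper is hypothetical, and its loose pattern match is an assumption, not the server's validation logic.

```bash
# Hypothetical helper: predict invalid_storage_arn on Claude Platform on AWS.
# Usage: check_storage_id ID PROVIDER_TYPE
check_storage_id() {
  case "$1" in
    # Assumption: any non-empty partition and bucket name counts as a bucket ARN.
    arn:?*:s3:::?*) echo ok ;;
    estrg_*)
      # AWS storage must be identified by its bucket ARN, not its estrg_ ID.
      if [ "$2" = aws ]; then echo invalid_storage_arn; else echo ok; fi
      ;;
    # Neither a bucket ARN nor an estrg_ ID.
    *) echo invalid_storage_arn ;;
  esac
}

check_storage_id estrg_01SDCCSbTxrXDpWc1phhtcfK aws
# prints invalid_storage_arn
```

An `ok` result only means the ID has an accepted shape; the API response remains the source of truth.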

## Example

```bash
# Requires EXTERNAL_STORAGE_ID and ANTHROPIC_API_KEY to be set.
curl "https://api.anthropic.com/v1/organizations/external_storage/$EXTERNAL_STORAGE_ID" \
    -H 'anthropic-version: 2026-10-21' \
    -H 'anthropic-beta: efs-2026-10-01' \
    -H "Authorization: Bearer $ANTHROPIC_API_KEY"
```

### Response (200)

```json
{
  "id": "estrg_01SDCCSbTxrXDpWc1phhtcfK",
  "created_at": "2024-10-30T23:58:27.427722Z",
  "display_name": "display_name",
  "provider_config": {
    "account_id": "111122223333",
    "bucket_name": "acme-safety-retention",
    "region": "us-east-1",
    "type": "aws"
  },
  "setup_template_version": "2",
  "status": {
    "type": "pending_configuration"
  },
  "type": "external_storage",
  "updated_at": "2024-10-30T23:58:27.427722Z",
  "user_profile_id": "uprof_01SDCCSbTxrXDpWc1phhtcfK"
}
```
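
`bucket_name` is returned without its scheme, so a full bucket URI has to be rebuilt from `provider_config.type`. A minimal sketch, assuming both fields have already been extracted from the response; the `bucket_uri` helper is hypothetical.

```bash
# Hypothetical helper: rebuild a bucket URI from provider_config fields.
# Usage: bucket_uri PROVIDER_TYPE BUCKET_NAME
bucket_uri() {
  case "$1" in
    aws) printf 's3://%s\n' "$2" ;;   # Amazon S3
    gcp) printf 'gs://%s\n' "$2" ;;   # Google Cloud Storage
    *)
      # Assumption: treat any undocumented provider type as an error.
      echo "unknown provider: $1" >&2
      return 1
      ;;
  esac
}

bucket_uri aws acme-safety-retention
# prints s3://acme-safety-retention
```

If jq is installed, the two arguments can be read from the response body with `jq -r '.provider_config.type'` and `jq -r '.provider_config.bucket_name'`.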

## Example (Claude Platform on AWS)

```bash
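# Signs the request with AWS Signature Version 4. For AWS storage,
# EXTERNAL_STORAGE_ID is the bucket ARN.
curl "https://aws-external-anthropic.$AWS_REGION.api.aws/v1/organizations/external_storage/$EXTERNAL_STORAGE_ID" \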
    -H 'anthropic-version: 2026-10-21' \
    -H 'anthropic-beta: efs-2026-10-01' \
    --aws-sigv4 "aws:amz:$AWS_REGION:aws-external-anthropic" \
    --user "$AWS_ACCESS_KEY_ID:$AWS_SECRET_ACCESS_KEY" \
    -H "x-amz-security-token: $AWS_SESSION_TOKEN" \
    -H "anthropic-workspace-id: $ANTHROPIC_AWS_WORKSPACE_ID"
```
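
A minimal sketch of the same request as a reusable wrapper; the `get_external_storage_aws` function is hypothetical.

```bash
# Hypothetical wrapper around the request above.
# Usage: get_external_storage_aws EXTERNAL_STORAGE_ID
get_external_storage_aws() {
  local id="$1"
  # Collect the curl options in the positional parameters.
  set -- \
    -H 'anthropic-version: 2026-10-21' \
    -H 'anthropic-beta: efs-2026-10-01' \
    --aws-sigv4 "aws:amz:$AWS_REGION:aws-external-anthropic" \
    --user "$AWS_ACCESS_KEY_ID:$AWS_SECRET_ACCESS_KEY" \
    -H "x-amz-security-token: $AWS_SESSION_TOKEN" \
    -H "anthropic-workspace-id: $ANTHROPIC_AWS_WORKSPACE_ID"
  curl "https://aws-external-anthropic.$AWS_REGION.api.aws/v1/organizations/external_storage/$id" "$@"
}
```

For example, `get_external_storage_aws arn:aws:s3:::acme-safety-retention` requests AWS storage by its bucket ARN.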