---
title: Get Federation Issuer
url: https://platform.claude.com/docs/en/api/beta/organization/federation/issuers/retrieve
---

# Get Federation Issuer

**GET** `/v1/organizations/federation_issuers/{federation_issuer_id}`

**Requires an OAuth access token with the `org:admin` scope.** Obtain one from `ant auth login --scope org:admin` or through a workload identity federation (WIF) rule; Admin API keys are not accepted. See [Manage WIF with the Admin API](https://platform.claude.com/docs/en/manage-claude/wif-admin-api?sdk=http).

Retrieve a federation issuer by its ID (`fdis_...`).

## Path parameters

- `federation_issuer_id: string`

  Tagged ID of the federation issuer to retrieve (`fdis_...`).
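
A script can catch a mistyped or wrong-kind ID before it sends a request. The following is a minimal sketch, assuming a hypothetical helper named `issuer_endpoint` that checks only the `fdis_` prefix; the API remains the authority on whether the ID exists.

```bash
# Hypothetical helper: print the retrieve URL for a federation issuer ID.
# Assumption: checking the fdis_ prefix is enough for a local sanity check.
issuer_endpoint() {
  case "$1" in
    fdis_?*)
      printf 'https://api.anthropic.com/v1/organizations/federation_issuers/%s\n' "$1"
      ;;
    *)
      echo "expected an ID starting with fdis_, got: $1" >&2
      return 1
      ;;
  esac
}

issuer_endpoint fdis_01SDCCSbTxrXDpWc1phhtcfK
```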

## Headers

- `"anthropic-version": optional string`

  The version of the Claude API to use.

  See [versioning and version history](https://platform.claude.com/docs/en/api/versioning?sdk=http) for details.

- `"anthropic-beta": optional array of AnthropicBeta`

  One or more beta versions to enable for this request.

  - `string`

  - `"computer-use-2024-10-22"`

  - `"computer-use-2025-01-24"`

  - `"output-128k-2025-02-19"`

  - `"mcp-client-2025-04-04"`

  - `"mcp-client-2025-11-20"`

  - `"dev-full-thinking-2025-05-14"`

  - `"interleaved-thinking-2025-05-14"`

  - `"code-execution-2025-05-22"`

  - `"context-1m-2025-08-07"`

  - `"context-management-2025-06-27"`

  - `"model-context-window-exceeded-2025-08-26"`

  - `"fast-mode-2026-02-01"`

  - `"output-300k-2026-03-24"`

  - `"user-profiles-2026-03-24"`

  - `"user-profiles-2026-08-18"`

  - `"user-profiles-2026-09-04"`

  - `"advisor-tool-2026-03-01"`

  - `"managed-agents-2026-04-01"`

  - `"dreaming-2026-04-21"`

  - `"thinking-token-count-2026-05-13"`

  - `"server-side-fallback-2026-06-01"`

  - `"server-side-fallback-2026-07-01"`

  - `"fallback-credit-2026-06-01"`

  - `"fallback-credit-2026-07-01"`

  - `"agent-memory-2026-07-22"`

  - `"mid-conversation-tool-changes-2026-07-01"`

  - `"compact-2026-01-12"`

  - `"computer-use-2025-11-24"`

  - `"mcp-tunnels-2026-06-22"`

  - `"structured-outputs-2025-11-13"`

  - `"task-budgets-2026-03-13"`

  - `"thinking-display-updates-2026-08-18"`

  - `"mid-conversation-output-config-2026-07-01"`

  - `"thinking-binding-controls-2026-08-01"`

  - `"mid-conversation-system-clear-at-2026-08-21"`

  - `"compact-2026-09-04"`

  - `"inline-tools-2026-09-15"`

  - `"mcp-client-2026-09-15"`

  - `"ce-plugins-2026-09-01"`

  - `"spend-limit-reads-2026-09-26"`

  - `"telemetry-destinations-2026-08-11"`

  - `"webhooks-2026-10-07"`

  - `"admin-user-sign-out-2026-10-08"`

  - `"message-threads-2026-08-12"`

  - `"analytics-usage-cost-2026-08-24"`

  - `"experimental-claude-tag-2026-10-21"`

  - `"admin-ip-allowlist-2026-10-22"`

  - `"ce-claude-code-managed-settings-2026-10-06"`

  - `"ce-connectors-2026-09-16"`

  - `"ce-project-tags-2026-10-09"`

  - `"efs-2026-10-01"`

  - `"google-managed-data-controls-2026-09-01"`

  - `"mcp-client-2026-11-21"`

  - `"platform-efs-attestation-2026-11-05"`

  - `"resumption-2026-10-08"`

  - `"thinking-display-titles-2026-12-01"`

  - `"user-profiles-billing-2026-10-01"`

## Returns

- `BetaFederationIssuer object`

  A registered external OIDC identity provider (IdP).

  Records an external IdP that the organization trusts for the RFC 7523
  jwt-bearer grant. The `issuer_url` must match the JWT `iss` claim exactly.

  - `type: "federation_issuer"`

    default: federation_issuer

  - `id: string`

    Tagged ID of the federation issuer.

  - `archived_at: string or null`

    When this issuer was archived. If set, all rules referencing this issuer reject token exchange.

    format: date-time

  - `archived_by_actor_id: string or null`

    Tagged ID (`user_`/`svac_`) of the actor that archived this issuer.

  - `check_jti: boolean`

    Whether the jwt-bearer exchange allows each `jti` value from this issuer to be used only once (replay protection). Applies only to assertions that carry a `jti` claim; assertions without one are accepted with no single-use check.

  - `created_at: string`

    When this issuer was created.

    format: date-time

  - `created_by_actor_id: string or null`

    Tagged ID (`user_`/`svac_`) of the actor that created this issuer.

  - `issuer_url: string`

    The expected `iss` claim value. The `iss` claim of an incoming JWT must match it exactly.

  - `jwks: BetaJWKSDiscovery or BetaJWKSExplicitURL or BetaJWKSInline`

    How signing keys are obtained for signature verification.

    - `BetaJWKSDiscovery object`

      JWKS located through the issuer's OIDC discovery document.

      - `type: "discovery"`

      - `ca_cert_pem: optional string or null`

        Optional custom CA (PEM) for TLS verification of the JWKS fetch.

        maxLength: 8192

      - `discovery_base: optional string or null`

        Set when the discovery URL differs from `issuer_url`.

    - `BetaJWKSExplicitURL object`

      JWKS fetched from a fixed endpoint.

      - `type: "explicit_url"`

      - `url: string`

        JWKS endpoint.

        minLength: 1

      - `ca_cert_pem: optional string or null`

        Optional custom CA (PEM) for TLS verification of the JWKS fetch.

        maxLength: 8192

    - `BetaJWKSInline object`

      JWKS supplied directly; no network fetch.

      - `type: "inline"`

      - `keys: array of map[unknown]`

        Inline JWK objects.

        minItems: 1

  - `jwks_polling_disabled_at: string or null`

    When Anthropic's JWKS poller paused polling for this issuer after repeated fetch failures; null if polling is not paused. Once the upstream JWKS endpoint is fixed, re-enable polling by sending `jwks_polling_disabled: false` to the issuer update endpoint (POST). You may need a Console session for this if the issuer backs a rule with any scope other than `workspace:developer` or `workspace:inference`. See [Permissions and constraints](https://platform.claude.com/docs/en/manage-claude/wif-admin-api?sdk=http#permissions-and-constraints).

    format: date-time

  - `max_jwt_lifetime_seconds: number`

    Maximum allowed iat→exp spread for assertions from this issuer (1-176400 seconds, i.e. up to 49h). Assertions must carry both `iat` and `exp`; a missing `iat` is rejected.

  - `name: string`

    Admin-chosen slug that identifies the issuer, for example `github-actions`.

  - `poll_status: BetaFederationIssuerPollStatus or null`

    Live state of Anthropic's JWKS polling for this issuer. Populated in both retrieve and list responses, including for archived issuers. Typically null for inline-key issuers (which are not polled), when poll status is temporarily unavailable, or before polling has started.

    - `consecutive_failures: number`

      Consecutive fetch failures since the last success.

    - `last_fetched_at: string or null`

      When the last successful fetch completed.

      format: date-time

    - `next_poll_at: string or null`

      When the next fetch is scheduled. Null if polling is paused.

      format: date-time

  - `updated_at: string`

    When this issuer was last updated.

    format: date-time

  - `updated_by_actor_id: string or null`

    Tagged ID (`user_`/`svac_`) of the actor that last updated this issuer.
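
The fields `archived_at`, `issuer_url`, `max_jwt_lifetime_seconds`, and `check_jti` together constrain which assertions an exchange accepts. The following sketch models those four rules locally; it is not the server's implementation and it skips signature verification. The `check_claims` function, the sample settings, the order of the checks, and the file that records seen `jti` values are all assumptions made for illustration.

```bash
# Hypothetical issuer settings, named after the response fields.
ISSUER_URL='https://token.actions.githubusercontent.com'
ARCHIVED_AT=''        # empty stands in for null
MAX_LIFETIME=3600     # max_jwt_lifetime_seconds (sample value)
CHECK_JTI=true

# Assumption: a temp file stands in for server-side replay tracking.
SEEN_JTI_FILE=$(mktemp)
trap 'rm -f "$SEEN_JTI_FILE"' EXIT

# Hypothetical helper. Usage: check_claims ISS IAT EXP [JTI]
check_claims() {
  iss=$1 iat=$2 exp=$3 jti=${4:-}
  if [ -n "$ARCHIVED_AT" ]; then
    echo 'reject: issuer archived'; return 1
  fi
  # Exact string comparison: even a trailing slash is a mismatch.
  if [ "$iss" != "$ISSUER_URL" ]; then
    echo 'reject: iss mismatch'; return 1
  fi
  if [ -z "$iat" ] || [ -z "$exp" ]; then
    echo 'reject: missing iat or exp'; return 1
  fi
  # Assumption: a lifetime equal to the maximum is allowed.
  if [ $((exp - iat)) -gt "$MAX_LIFETIME" ]; then
    echo 'reject: lifetime too long'; return 1
  fi
  # Single-use applies only when a jti claim is present.
  if [ "$CHECK_JTI" = true ] && [ -n "$jti" ]; then
    if grep -qxF -- "$jti" "$SEEN_JTI_FILE"; then
      echo 'reject: jti replayed'; return 1
    fi
    printf '%s\n' "$jti" >> "$SEEN_JTI_FILE"
  fi
  echo 'accept'
}

check_claims "$ISSUER_URL" 1000 1300 job-1           # prints: accept
check_claims "$ISSUER_URL" 1000 1300 job-1 || true   # prints: reject: jti replayed
```

The `jti` is recorded last so that an assertion rejected for another reason does not consume its value in this model.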
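
The `jwks` field is a union keyed on `type`, so the place to look when debugging key problems depends on the variant. This minimal sketch prints that location. It assumes the discovery document sits at the standard OpenID Connect path `/.well-known/openid-configuration` and that `discovery_base` replaces `issuer_url` as the base of that path; `key_source` is a hypothetical helper.

```bash
# Hypothetical helper. Usage: key_source TYPE ISSUER_URL DISCOVERY_BASE URL
# Pass the literal word null for fields that are null or absent.
key_source() {
  jwks_type=$1 issuer_url=$2 discovery_base=$3 url=$4
  case "$jwks_type" in
    discovery)
      base=$issuer_url
      # Assumption: discovery_base overrides issuer_url as the base URL.
      if [ "$discovery_base" != null ]; then base=$discovery_base; fi
      # Drop one trailing slash before appending the well-known path.
      printf '%s/.well-known/openid-configuration\n' "${base%/}"
      ;;
    explicit_url) printf '%s\n' "$url" ;;
    inline) echo 'inline keys (no network fetch)' ;;
    *) echo "unknown jwks type: $jwks_type" >&2; return 1 ;;
  esac
}

key_source discovery https://token.actions.githubusercontent.com null null
# prints: https://token.actions.githubusercontent.com/.well-known/openid-configuration
```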

## Example

```bash
curl https://api.anthropic.com/v1/organizations/federation_issuers/$FEDERATION_ISSUER_ID \
    -H 'anthropic-version: 2026-10-21' \
    -H "Authorization: Bearer $ANTHROPIC_API_KEY"
```
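
By default, `curl` exits with status 0 even when the server returns an HTTP error, which can hide an authorization failure in a script. This is a minimal sketch of a wrapper that fails loudly instead; the function name `fetch_issuer` is hypothetical, and the variable `ANTHROPIC_AUTH_TOKEN` holds an OAuth access token with the `org:admin` scope.

```bash
# Hypothetical wrapper. Usage: fetch_issuer FEDERATION_ISSUER_ID
# ANTHROPIC_AUTH_TOKEN holds an org:admin OAuth access token.
fetch_issuer() {
  if [ -z "${ANTHROPIC_AUTH_TOKEN:-}" ]; then
    echo 'ANTHROPIC_AUTH_TOKEN is not set' >&2
    return 1
  fi
  # --fail returns a nonzero status on HTTP 400 and above;
  # --silent --show-error hides the progress meter but keeps error messages.
  curl --fail --silent --show-error \
      "https://api.anthropic.com/v1/organizations/federation_issuers/$1" \
      -H 'anthropic-version: 2026-10-21' \
      -H "Authorization: Bearer $ANTHROPIC_AUTH_TOKEN"
}
```

For example, `fetch_issuer "$FEDERATION_ISSUER_ID" > issuer.json || exit 1` stops a script when the request fails.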

### Response (200)

```json
{
  "id": "fdis_01SDCCSbTxrXDpWc1phhtcfK",
  "archived_at": "2019-12-27T18:11:19.117Z",
  "archived_by_actor_id": "archived_by_actor_id",
  "check_jti": true,
  "created_at": "2024-10-30T23:58:27.427722Z",
  "created_by_actor_id": "created_by_actor_id",
  "issuer_url": "https://token.actions.githubusercontent.com",
  "jwks": {
    "type": "discovery",
    "ca_cert_pem": "ca_cert_pem",
    "discovery_base": "discovery_base"
  },
  "jwks_polling_disabled_at": "2019-12-27T18:11:19.117Z",
  "max_jwt_lifetime_seconds": 0,
  "name": "github-actions",
  "poll_status": {
    "consecutive_failures": 0,
    "last_fetched_at": "2019-12-27T18:11:19.117Z",
    "next_poll_at": "2019-12-27T18:11:19.117Z"
  },
  "type": "federation_issuer",
  "updated_at": "2024-10-30T23:58:27.427722Z",
  "updated_by_actor_id": "updated_by_actor_id"
}
```
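
A monitoring job can reduce `jwks.type`, `jwks_polling_disabled_at`, and `poll_status.consecutive_failures` to a single status. The following is a minimal sketch; the helper names and status labels are assumptions rather than API values, and `polling_state_from_file` assumes `jq` is installed.

```bash
# Hypothetical helper. Usage: polling_state JWKS_TYPE DISABLED_AT FAILURES
# Pass the literal word null for null fields. Labels are illustrative only.
polling_state() {
  jwks_type=$1 disabled_at=$2 failures=$3
  if [ "$jwks_type" = inline ]; then
    echo 'not-polled'   # inline keys need no network fetch
  elif [ "$disabled_at" != null ]; then
    echo 'paused'       # polling stopped after repeated fetch failures
  elif [ "$failures" = null ]; then
    echo 'unknown'      # poll_status unavailable or polling not started
  elif [ "$failures" -gt 0 ]; then
    echo 'failing'
  else
    echo 'healthy'
  fi
}

# Hypothetical helper: read the three fields from a saved response (needs jq).
polling_state_from_file() {
  # Unquoted on purpose: jq prints three space-separated words.
  polling_state $(jq -r '[.jwks.type, .jwks_polling_disabled_at,
      .poll_status.consecutive_failures] | map(tostring) | join(" ")' "$1")
}

polling_state discovery null 0   # prints: healthy
```

The paused check comes before the failure count because a paused issuer needs a manual re-enable, while a failing one is still being polled.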