---
title: Get Federation Rule
url: https://platform.claude.com/docs/en/api/beta/organization/federation/rules/retrieve
---

# Get Federation Rule

**GET** `/v1/organizations/federation_rules/{federation_rule_id}`

**Requires an OAuth access token with the `org:admin` scope**, from `ant auth login --scope org:admin` or a workload identity federation rule; Admin API keys are not accepted. See [Manage WIF with the Admin API](https://platform.claude.com/docs/en/manage-claude/wif-admin-api?sdk=http).

Retrieve a federation rule by its ID (`fdrl_...`).

## Path parameters

- `federation_rule_id: string`

  ID of the federation rule.
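
Because rule IDs carry the `fdrl_` prefix, a client can catch a mismatched ID (such as a service account ID) before sending a request. This is a minimal sketch: the `federation_rule_url` helper is hypothetical, and it checks only the prefix, not whether the rule exists.

```bash
# Hypothetical helper: print the retrieve URL, or fail if the ID lacks the fdrl_ prefix.
federation_rule_url() {
  case "$1" in
    fdrl_?*)
      printf 'https://api.anthropic.com/v1/organizations/federation_rules/%s\n' "$1"
      ;;
    *)
      echo "expected a federation rule ID (fdrl_...), got: $1" >&2
      return 1
      ;;
  esac
}

federation_rule_url fdrl_01SDCCSbTxrXDpWc1phhtcfK
# https://api.anthropic.com/v1/organizations/federation_rules/fdrl_01SDCCSbTxrXDpWc1phhtcfK
```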

## Headers

- `"anthropic-version": optional string`

  The version of the Claude API you want to use.

  For the versioning policy and version history, see [Versioning](https://platform.claude.com/docs/en/api/versioning?sdk=http).

- `"anthropic-beta": optional array of AnthropicBeta`

  Optional header to specify the beta version(s) you want to use.

  - `string`

  - `"computer-use-2024-10-22"`

  - `"computer-use-2025-01-24"`

  - `"output-128k-2025-02-19"`

  - `"mcp-client-2025-04-04"`

  - `"mcp-client-2025-11-20"`

  - `"dev-full-thinking-2025-05-14"`

  - `"interleaved-thinking-2025-05-14"`

  - `"code-execution-2025-05-22"`

  - `"context-1m-2025-08-07"`

  - `"context-management-2025-06-27"`

  - `"model-context-window-exceeded-2025-08-26"`

  - `"fast-mode-2026-02-01"`

  - `"output-300k-2026-03-24"`

  - `"user-profiles-2026-03-24"`

  - `"user-profiles-2026-08-18"`

  - `"user-profiles-2026-09-04"`

  - `"advisor-tool-2026-03-01"`

  - `"managed-agents-2026-04-01"`

  - `"dreaming-2026-04-21"`

  - `"thinking-token-count-2026-05-13"`

  - `"server-side-fallback-2026-06-01"`

  - `"server-side-fallback-2026-07-01"`

  - `"fallback-credit-2026-06-01"`

  - `"fallback-credit-2026-07-01"`

  - `"agent-memory-2026-07-22"`

  - `"mid-conversation-tool-changes-2026-07-01"`

  - `"compact-2026-01-12"`

  - `"computer-use-2025-11-24"`

  - `"mcp-tunnels-2026-06-22"`

  - `"structured-outputs-2025-11-13"`

  - `"task-budgets-2026-03-13"`

  - `"thinking-display-updates-2026-08-18"`

  - `"mid-conversation-output-config-2026-07-01"`

  - `"thinking-binding-controls-2026-08-01"`

  - `"mid-conversation-system-clear-at-2026-08-21"`

  - `"compact-2026-09-04"`

  - `"inline-tools-2026-09-15"`

  - `"mcp-client-2026-09-15"`

  - `"ce-plugins-2026-09-01"`

  - `"spend-limit-reads-2026-09-26"`

  - `"telemetry-destinations-2026-08-11"`

  - `"webhooks-2026-10-07"`

  - `"admin-user-sign-out-2026-10-08"`

  - `"message-threads-2026-08-12"`

  - `"analytics-usage-cost-2026-08-24"`

  - `"experimental-claude-tag-2026-10-21"`

  - `"admin-ip-allowlist-2026-10-22"`

  - `"ce-claude-code-managed-settings-2026-10-06"`

  - `"ce-connectors-2026-09-16"`

  - `"ce-project-tags-2026-10-09"`

  - `"efs-2026-10-01"`

  - `"google-managed-data-controls-2026-09-01"`

  - `"mcp-client-2026-11-21"`

  - `"platform-efs-attestation-2026-11-05"`

  - `"resumption-2026-10-08"`

  - `"thinking-display-titles-2026-12-01"`

  - `"user-profiles-billing-2026-10-01"`
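
The `anthropic-beta` header is typed as an array, but an HTTP header value is a single string. The sketch below assumes multiple values are joined with commas; the `beta_header` helper is hypothetical, and the two beta names are picked from the list only for illustration, not because this endpoint needs them.

```bash
# Hypothetical helper: join beta names into one header line.
# Assumption: multiple values are sent comma-separated.
beta_header() {
  local IFS=','  # "$*" joins arguments with the first character of IFS
  printf 'anthropic-beta: %s\n' "$*"
}

beta_header mcp-client-2025-04-04 context-management-2025-06-27
# anthropic-beta: mcp-client-2025-04-04,context-management-2025-06-27
```

The result can be passed to curl as `-H "$(beta_header mcp-client-2025-04-04)"`.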

## Returns

- `BetaFederationRule object`

  Authorization rule that binds an external OIDC identity to an Anthropic
  target, such as a service account.

  At token exchange, the rule evaluates its match conditions and mints an
  OAuth access token for the resolved target. The token is scoped to a
  single workspace where the rule is enabled; when the rule is enabled for
  more than one, the caller chooses the workspace at exchange time.

  For rules enabled via `workspace_ids` or `applies_to_all_workspaces`, the
  target service account must be a member of that workspace (it is
  implicitly a member of the default workspace). Rules that carry only the
  legacy `workspace_id` binding do not enforce this membership check.

  - `type: "federation_rule"`

    default: federation_rule

  - `id: string`

    Tagged ID of the federation rule.

  - `applies_to_all_workspaces: boolean`

    When true, this rule is enabled for every workspace in the organization, including workspaces created after the rule, and `workspace_ids` is ignored at exchange time.

  - `archived_at: string or null`

    If set, this rule is archived and rejects token exchange.

    format: date-time

  - `archived_by_actor_id: string or null`

    Tagged ID (`user_`/`svac_`) of the actor that archived this rule.

  - `attributes: map[string] or null`

    CEL expressions extracting named values from claims. Not yet supported; always null.

  - `created_at: string`

    When this rule was created.

    format: date-time

  - `created_by_actor_id: string or null`

    Tagged ID (`user_`/`svac_`) of the actor that created this rule.

  - `description: string or null`

    Optional free-text description.

  - `issuer_id: string`

    Tagged ID of the issuer whose tokens this rule accepts.

  - `issuer_name: string or null`

    Issuer's display name at read time.

  - `match: BetaFederationRuleMatch`

    Conditions the verified JWT must satisfy for this rule to apply. All populated matcher fields must pass.

    - `audience: optional string or null`

      Exact match against the `aud` claim; if `aud` is an array, any one element may match. When this field is omitted, the JWT's `aud` must still equal Anthropic's expected audience for the issuer; setting this field overrides that default.

      maxLength: 1024

    - `claims: optional map[string] or null`

      Exact-match `{claim: value}` pairs against top-level claims. Only string-valued claims can be matched; use `condition` for non-string claims.

    - `condition: optional string or null`

      CEL expression over claims for logic the structural fields can't express. Must evaluate to a boolean and may reference only the `claims` variable; a constant-true expression (such as `true`) is rejected with 400.

      maxLength: 4096

    - `subject_prefix: optional string or null`

      Match the verified JWT `sub` claim. Exact match unless the value ends with `*`, in which case it is a prefix match. Example: `repo:my-org/my-repo:ref:refs/heads/main`.

      maxLength: 1024

  - `name: string`

    Admin-chosen slug identifier.

  - `oauth_scope: string`

    Space-separated OAuth scopes granted on the minted token.

  - `target: BetaServiceAccountTarget`

    What this rule targets. Check `type` before reading the other fields. Tokens minted via a rule whose target `type` is `service_account` act as that service account.

    - `type: "service_account"`

    - `service_account_id: string`

      Tagged ID of the service account to mint tokens for.

    - `service_account_name: optional string or null`

      Service account's display name at read time. Ignored on writes.

  - `token_lifetime_seconds: number`

    Lifetime in seconds of access tokens minted via this rule. Minted tokens are capped at `max(60, min(this value, 2 × remaining assertion validity))` seconds: the smaller of this value and twice the assertion's remaining validity, with a floor of 60.

  - `updated_at: string`

    When this rule was last updated.

    format: date-time

  - `updated_by_actor_id: string or null`

    Tagged ID (`user_`/`svac_`) of the actor that last updated this rule.

  - `workspace_id: string or null`

    Legacy single-workspace binding. Prefer `workspace_ids` and the `/federation_rules/{federation_rule_id}/workspaces` sub-resource for managing workspace enablement.

  - `workspace_ids: array of string`

    Tagged IDs of the workspaces this rule is enabled for. May be empty for older rules that only carry the legacy `workspace_id` binding. Ignored at exchange time when `applies_to_all_workspaces` is true (the list may still be non-empty).
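
To show how the `match` fields divide the work, here is a sketch of a `match` object with all four populated, so a JWT must pass all four. The audience URL and the claim names `repository_owner` and `groups` are hypothetical; which claims exist depends on your issuer. The sketch also assumes `claims.groups` is a list, which is why it goes in `condition` rather than `claims`.

```bash
# Hypothetical values: the audience, repository_owner, and groups are illustrative only.
# Assumption: groups is a list claim, so it needs a CEL condition instead of claims.
example_match() {
  cat <<'JSON'
{
  "audience": "https://example.com/my-audience",
  "claims": { "repository_owner": "my-org" },
  "condition": "'deployers' in claims.groups",
  "subject_prefix": "repo:my-org/my-repo:*"
}
JSON
}

example_match
```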
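
Despite its name, `subject_prefix` is an exact match unless the value ends with `*`. A minimal sketch of that rule follows; the `subject_matches` helper is hypothetical and models only the documented behavior rather than the server's code.

```bash
# Hypothetical helper: succeed if the JWT sub ($2) satisfies subject_prefix ($1).
subject_matches() {
  local pattern="$1" sub="$2"
  case "$pattern" in
    *'*')
      # Trailing *: drop it and compare as a literal prefix.
      local prefix="${pattern%?}"
      case "$sub" in
        "$prefix"*) return 0 ;;
        *) return 1 ;;
      esac
      ;;
    *)
      # No trailing *: require an exact match.
      [ "$sub" = "$pattern" ]
      ;;
  esac
}

subject_matches 'repo:my-org/my-repo:*' 'repo:my-org/my-repo:ref:refs/heads/main' && echo 'match'
# match
subject_matches 'repo:my-org/my-repo' 'repo:my-org/my-repo:ref:refs/heads/main' || echo 'no match'
# no match
```

Placing a delimiter before the `*` keeps a prefix narrow: `repo:my-org/my-repo*` would also accept subjects that begin with `repo:my-org/my-repo-fork`.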
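
The cap on `token_lifetime_seconds` means a minted token can be shorter-lived than the configured value. The sketch below evaluates the documented formula; the `lifetime_cap` helper and the sample inputs are hypothetical, and both inputs are assumed to be whole seconds.

```bash
# Hypothetical helper: max(60, min(configured, 2 * remaining assertion validity)).
# Assumption: both arguments are integer seconds.
lifetime_cap() {
  local configured="$1" remaining="$2"
  local cap=$((2 * remaining))
  if [ "$configured" -lt "$cap" ]; then cap="$configured"; fi  # min(...)
  if [ "$cap" -lt 60 ]; then cap=60; fi                        # max(60, ...)
  echo "$cap"
}

lifetime_cap 3600 3600  # 3600: the configured value is the limit
lifetime_cap 3600 300   # 600: twice the remaining validity is the limit
lifetime_cap 3600 10    # 60: the floor applies
```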

## Example

```bash
curl https://api.anthropic.com/v1/organizations/federation_rules/$FEDERATION_RULE_ID \
    -H 'anthropic-version: 2026-10-21' \
    -H "Authorization: Bearer $ANTHROPIC_API_KEY"
```

### Response (200)

```json
{
  "id": "fdrl_01SDCCSbTxrXDpWc1phhtcfK",
  "applies_to_all_workspaces": true,
  "archived_at": "2019-12-27T18:11:19.117Z",
  "archived_by_actor_id": "archived_by_actor_id",
  "attributes": {
    "foo": "string"
  },
  "created_at": "2024-10-30T23:58:27.427722Z",
  "created_by_actor_id": "created_by_actor_id",
  "description": "description",
  "issuer_id": "issuer_id",
  "issuer_name": "issuer_name",
  "match": {
    "audience": "audience",
    "claims": {
      "foo": "string"
    },
    "condition": "condition",
    "subject_prefix": "subject_prefix"
  },
  "name": "prod-deploy-pipeline",
  "oauth_scope": "oauth_scope",
  "target": {
    "service_account_id": "svac_01SDCCSbTxrXDpWc1phhtcfK",
    "type": "service_account",
    "service_account_name": "service_account_name"
  },
  "token_lifetime_seconds": 0,
  "type": "federation_rule",
  "updated_at": "2024-10-30T23:58:27.427722Z",
  "updated_by_actor_id": "updated_by_actor_id",
  "workspace_id": "workspace_id",
  "workspace_ids": [
    "string"
  ]
}
```
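
Four response fields together determine whether a rule can be used for a given workspace: `archived_at`, `applies_to_all_workspaces`, `workspace_ids`, and the legacy `workspace_id`. The sketch below combines them in one check. The `rule_enabled_for` helper and the `ws_*` IDs are hypothetical, and it checks the legacy binding for older rules that carry only `workspace_id`, where `workspace_ids` may be empty.

```bash
# Hypothetical helper. Arguments:
#   workspace archived_at applies_to_all_workspaces workspace_id [workspace_ids...]
# Pass an empty string for a JSON null.
rule_enabled_for() {
  local workspace="$1" archived_at="$2" all="$3" legacy="$4"
  shift 4
  if [ -n "$archived_at" ]; then return 1; fi  # archived rules reject exchange
  if [ "$all" = "true" ]; then return 0; fi    # workspace_ids is ignored
  if [ "$#" -eq 0 ]; then
    # workspace_ids may be empty for older rules that only carry the legacy binding.
    [ -n "$legacy" ] && [ "$workspace" = "$legacy" ]
    return
  fi
  local id
  for id in "$@"; do
    if [ "$id" = "$workspace" ]; then return 0; fi
  done
  return 1
}

# ws_a, ws_b, and ws_c are placeholder workspace IDs.
rule_enabled_for ws_b '' false '' ws_a ws_b && echo 'enabled'
# enabled
rule_enabled_for ws_c '' false '' ws_a ws_b || echo 'not enabled'
# not enabled
```

This check does not model the match conditions or the service account's workspace membership, so an exchange can still fail when it succeeds.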