---
title: Get File Metadata
url: https://platform.claude.com/docs/en/api/beta/files/retrieve_metadata
---

# Get File Metadata

**GET** `/v1/files/{file_id}`

Retrieve the metadata for a single file, including its filename, MIME type, size, and creation time.

## Path parameters

- `file_id: string`

  ID of the file whose metadata you want to retrieve.

## Headers

- `"anthropic-version": optional string`

  The version of the Claude API you want to use.

  For details and the version history, see [API versioning](https://platform.claude.com/docs/en/api/versioning?sdk=http).

- `"anthropic-beta": optional array of AnthropicBeta`

  Optional header that specifies one or more beta versions to use. Each element is either a `string` or one of the named values in this list.

  - `string`

  - `"computer-use-2024-10-22"`

  - `"computer-use-2025-01-24"`

  - `"output-128k-2025-02-19"`

  - `"mcp-client-2025-04-04"`

  - `"mcp-client-2025-11-20"`

  - `"dev-full-thinking-2025-05-14"`

  - `"interleaved-thinking-2025-05-14"`

  - `"code-execution-2025-05-22"`

  - `"context-1m-2025-08-07"`

  - `"context-management-2025-06-27"`

  - `"model-context-window-exceeded-2025-08-26"`

  - `"fast-mode-2026-02-01"`

  - `"output-300k-2026-03-24"`

  - `"user-profiles-2026-03-24"`

  - `"user-profiles-2026-08-18"`

  - `"user-profiles-2026-09-04"`

  - `"advisor-tool-2026-03-01"`

  - `"managed-agents-2026-04-01"`

  - `"dreaming-2026-04-21"`

  - `"thinking-token-count-2026-05-13"`

  - `"server-side-fallback-2026-06-01"`

  - `"server-side-fallback-2026-07-01"`

  - `"fallback-credit-2026-06-01"`

  - `"fallback-credit-2026-07-01"`

  - `"agent-memory-2026-07-22"`

  - `"mid-conversation-tool-changes-2026-07-01"`

  - `"compact-2026-01-12"`

  - `"computer-use-2025-11-24"`

  - `"mcp-tunnels-2026-06-22"`

  - `"structured-outputs-2025-11-13"`

  - `"task-budgets-2026-03-13"`

  - `"thinking-display-updates-2026-08-18"`

  - `"mid-conversation-output-config-2026-07-01"`

  - `"thinking-binding-controls-2026-08-01"`

  - `"mid-conversation-system-clear-at-2026-08-21"`

  - `"compact-2026-09-04"`

  - `"inline-tools-2026-09-15"`

  - `"mcp-client-2026-09-15"`

  - `"ce-plugins-2026-09-01"`

  - `"spend-limit-reads-2026-09-26"`

  - `"telemetry-destinations-2026-08-11"`

  - `"webhooks-2026-10-07"`

  - `"admin-user-sign-out-2026-10-08"`

  - `"message-threads-2026-08-12"`

  - `"analytics-usage-cost-2026-08-24"`

  - `"experimental-claude-tag-2026-10-21"`

  - `"admin-ip-allowlist-2026-10-22"`

  - `"ce-claude-code-managed-settings-2026-10-06"`

  - `"ce-connectors-2026-09-16"`

  - `"ce-project-tags-2026-10-09"`

  - `"efs-2026-10-01"`

  - `"google-managed-data-controls-2026-09-01"`

  - `"mcp-client-2026-11-21"`

  - `"platform-efs-attestation-2026-11-05"`

  - `"resumption-2026-10-08"`

  - `"thinking-display-titles-2026-12-01"`

  - `"user-profiles-billing-2026-10-01"`

- `"anthropic-workspace-id": optional string`

  Optional header to select the Workspace for this request. The value is a Workspace ID (for example, `wrkspc_011CZkZaBF1tNoB5wlCeusgy`).

  Only needed for credentials that can act on more than one Workspace. A credential that belongs to a specific Workspace may omit it; if sent, it must match that Workspace.
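The optional headers above only need to be sent when they apply. The following is a minimal sketch of a request that adds them conditionally. The function name `get_file_metadata` and the variables `ANTHROPIC_BETAS` and `ANTHROPIC_WORKSPACE_ID` are hypothetical, and the sketch assumes that several beta values are sent as one comma-separated header value.

```bash
# Hypothetical helper: fetch the metadata for the file ID passed as $1.
# ANTHROPIC_BETAS and ANTHROPIC_WORKSPACE_ID are illustrative variable names.
# Assumption: multiple betas go in ANTHROPIC_BETAS as a comma-separated list.
get_file_metadata() {
  # ${VAR:+...} expands to the -H flag and its value only when VAR is non-empty,
  # so an unset variable sends no header at all.
  curl -sS "https://api.anthropic.com/v1/files/$1" \
    -H 'anthropic-version: 2026-10-21' \
    -H "Authorization: Bearer $ANTHROPIC_API_KEY" \
    ${ANTHROPIC_BETAS:+-H "anthropic-beta: $ANTHROPIC_BETAS"} \
    ${ANTHROPIC_WORKSPACE_ID:+-H "anthropic-workspace-id: $ANTHROPIC_WORKSPACE_ID"}
}
```

With a credential that belongs to a single Workspace, leave `ANTHROPIC_WORKSPACE_ID` unset and call `get_file_metadata "$FILE_ID"`.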

## Returns

- `BetaFileMetadata object`

  - `type: "file"`

    Object type.

    For files, this is always `"file"`.

  - `id: string`

    Unique object identifier.

    The format and length of IDs may change over time.

  - `created_at: string`

    RFC 3339 datetime string for when the file was created.

    format: date-time

  - `filename: string`

    Original filename of the uploaded file.

    minLength: 1, maxLength: 500

  - `mime_type: string`

    MIME type of the file.

    minLength: 1, maxLength: 255

  - `size_bytes: number`

    Size of the file in bytes.

    minimum: 0

  - `downloadable: optional boolean`

    Whether the file can be downloaded.

    default: false

  - `expires_at: optional string or null`

    RFC 3339 datetime string for when the file expires and becomes unavailable for download, or `null` if the file does not expire. For files uploaded with `expires_in_seconds`, this is the upload time plus that number of seconds.

    format: date-time

  - `scope: optional BetaFileScope or null`

    The context in which this file was created (e.g., a session).

    - `type: "session"`

      The type of scope (e.g., `"session"`).

    - `id: string`

      The ID of the scoping resource (e.g., the session ID).
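Taken together, `downloadable` and `expires_at` indicate whether a download is worth attempting. The sketch below combines them with `jq`. The function name `is_downloadable_now` is hypothetical, and the sketch assumes timestamps are in UTC with a trailing `Z`, as in the sample response on this page.

```bash
# Hypothetical helper: read a BetaFileMetadata object on stdin and exit 0
# if the file is downloadable and has not expired, non-zero otherwise.
is_downloadable_now() {
  jq -e '
    # downloadable is optional and defaults to false.
    (.downloadable // false) and
    # A null or missing expires_at is treated as no expiry.
    (.expires_at == null or
      # Assumption: UTC timestamp ending in Z. fromdateiso8601 rejects
      # fractional seconds, so strip them before parsing.
      ((.expires_at | sub("\\.[0-9]+Z$"; "Z") | fromdateiso8601) > now))
  ' > /dev/null
}
```

Because the result is an exit status, it fits directly in a condition such as `if is_downloadable_now < metadata.json; then ...; fi`, where `metadata.json` is a saved response. The check uses the local clock, so treat it as a hint rather than a guarantee.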

## Errors

In addition to the general [HTTP errors](https://platform.claude.com/docs/en/api/errors?sdk=http) that any method can return, this method can return the codes below.

Each code is the value of `error.details.error_code` in the response body.

- `claude_code_key_creator_not_member` (HTTP status 400)

  The API key belongs to the Claude Code workspace, and the user who created it is no longer a member of the organization or of that workspace.

- `cmek_key_disabled` (HTTP status 400)

  The workspace's customer-managed encryption key is disabled or revoked. Re-enable the key, then retry.

- `cmek_key_network_blocked` (HTTP status 400)

  The key management service's network access controls blocked the request to the workspace's customer-managed encryption key. The key itself may be healthy.

- `organization_on_hold` (HTTP status 400)

  Anthropic has disabled the organization for trust and safety reasons. An organization disabled for any other reason, such as billing, does not get this code. `appeal_url`, when present, is where the organization can appeal.
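All four codes share HTTP status 400, so a client has to read `error.details.error_code` to tell them apart. One possible way to do that is sketched here, assuming `jq` is available. The function names and the suggested next steps are illustrative assumptions based on the descriptions above.

```bash
# Hypothetical helper: print error.details.error_code from a response body
# on stdin, or print nothing when the field is absent.
read_error_code() {
  jq -r '.error.details.error_code // empty'
}

# Hypothetical helper: map the error code in $1 to a suggested next step.
# The suggestions are assumptions drawn from the code descriptions.
suggest_next_step() {
  case "$1" in
    claude_code_key_creator_not_member)
      echo "use an API key created by a current member" ;;
    cmek_key_disabled)
      echo "re-enable the encryption key, then retry" ;;
    cmek_key_network_blocked)
      echo "review the network access controls of the key management service" ;;
    organization_on_hold)
      echo "appeal through appeal_url, if present" ;;
    *)
      # Unknown or empty code: fall back to general HTTP error handling.
      echo "handle as a general HTTP error" ;;
  esac
}
```

For a saved error body, call `suggest_next_step "$(read_error_code < error.json)"`. The fallback branch keeps the script working when the response carries no code or one that is not listed here.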

## Example

```bash
# Set FILE_ID and ANTHROPIC_API_KEY before running.
curl "https://api.anthropic.com/v1/files/$FILE_ID" \
    -H 'anthropic-version: 2026-10-21' \
    -H "Authorization: Bearer $ANTHROPIC_API_KEY"
```

### Response (200)

```json
{
  "id": "file_011CNha8iCJcU1wXNR6q4V8w",
  "created_at": "2025-04-15T18:37:24.100435Z",
  "filename": "document.pdf",
  "mime_type": "application/pdf",
  "size_bytes": 102400,
  "type": "file",
  "downloadable": false,
  "expires_at": "2025-05-15T18:37:24.100435Z",
  "scope": {
    "id": "id",
    "type": "session"
  }
}
```
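For files uploaded with `expires_in_seconds`, `expires_at` is the upload time plus that value. Subtracting the two timestamps in a response gives the file's lifetime from creation to expiry. A minimal sketch with `jq` follows. The function name `file_lifetime_seconds` is hypothetical, and the sketch assumes that both timestamps are UTC with a trailing `Z`.

```bash
# Hypothetical helper: read a BetaFileMetadata object on stdin and print its
# lifetime in whole seconds, or "never" when the file does not expire.
file_lifetime_seconds() {
  jq -r '
    # Assumption: UTC timestamps ending in Z. Drop fractional seconds,
    # then convert to seconds since the Unix epoch.
    def epoch: sub("\\.[0-9]+Z$"; "Z") | fromdateiso8601;
    if .expires_at == null then "never"
    else (.expires_at | epoch) - (.created_at | epoch)
    end
  '
}
```

For the sample response above, April 15 to May 15 at the same time of day is 30 days, so the function prints `2592000` (30 × 86,400 seconds).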

## Example (Claude Platform on AWS)

```bash
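# Signs the request with AWS Signature Version 4 (requires curl 7.75.0 or later).
# The x-amz-security-token header carries the session token for temporary AWS credentials.
curl "https://aws-external-anthropic.$AWS_REGION.api.aws/v1/files/$FILE_ID" \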
    -H 'anthropic-version: 2026-10-21' \
    --aws-sigv4 "aws:amz:$AWS_REGION:aws-external-anthropic" \
    --user "$AWS_ACCESS_KEY_ID:$AWS_SECRET_ACCESS_KEY" \
    -H "x-amz-security-token: $AWS_SESSION_TOKEN" \
    -H "anthropic-workspace-id: $ANTHROPIC_AWS_WORKSPACE_ID"
```

## Example (Google Cloud, Anthropic managed)

```bash
# Authenticates with an access token from Application Default Credentials.
curl "https://claude.googleapis.com/v1/projects/$ANTHROPIC_GOOGLE_CLOUD_PROJECT/locations/global/workspaces/$ANTHROPIC_GOOGLE_CLOUD_WORKSPACE_ID/invoke/v1/files/$FILE_ID" \
    -H 'anthropic-version: 2026-10-21' \
    -H "Authorization: Bearer $(gcloud auth application-default print-access-token)"
```

## Example (Microsoft Foundry)

```bash
# Authenticates with the Foundry API key, sent in the api-key header.
curl "https://$ANTHROPIC_FOUNDRY_RESOURCE.services.ai.azure.com/anthropic/v1/files/$FILE_ID" \
    -H 'anthropic-version: 2026-10-21' \
    -H "api-key: $ANTHROPIC_FOUNDRY_API_KEY"
```