---
title: Get Google-Managed Data Controls
url: https://platform.claude.com/docs/en/api/beta/user_profiles/providers/google/data_controls/retrieve
---

# Get Google-Managed Data Controls

**GET** `/v1/user_profiles/{user_profile_id}/providers/google/data_controls`

Get a user profile's encryption keys and storage buckets for Claude on Google Cloud's Agent Platform, along with each region's status.

## Path parameters

- `user_profile_id: string`

  The ID of the user profile whose Google-managed data controls to retrieve (`uprof_...`).

## Headers

- `"anthropic-version": optional string`

  The version of the Claude API you want to use.

  Read more about [versioning and our version history](https://platform.claude.com/docs/en/api/versioning?sdk=http).

- `"anthropic-beta": optional array of AnthropicBeta`

  This endpoint is in beta. Although the header is typed as optional, requests to this endpoint must include `google-managed-data-controls-2026-09-01` in it.

  - `string`

  - `"computer-use-2024-10-22"`

  - `"computer-use-2025-01-24"`

  - `"output-128k-2025-02-19"`

  - `"mcp-client-2025-04-04"`

  - `"mcp-client-2025-11-20"`

  - `"dev-full-thinking-2025-05-14"`

  - `"interleaved-thinking-2025-05-14"`

  - `"code-execution-2025-05-22"`

  - `"context-1m-2025-08-07"`

  - `"context-management-2025-06-27"`

  - `"model-context-window-exceeded-2025-08-26"`

  - `"fast-mode-2026-02-01"`

  - `"output-300k-2026-03-24"`

  - `"user-profiles-2026-03-24"`

  - `"user-profiles-2026-08-18"`

  - `"user-profiles-2026-09-04"`

  - `"advisor-tool-2026-03-01"`

  - `"managed-agents-2026-04-01"`

  - `"dreaming-2026-04-21"`

  - `"thinking-token-count-2026-05-13"`

  - `"server-side-fallback-2026-06-01"`

  - `"server-side-fallback-2026-07-01"`

  - `"fallback-credit-2026-06-01"`

  - `"fallback-credit-2026-07-01"`

  - `"agent-memory-2026-07-22"`

  - `"mid-conversation-tool-changes-2026-07-01"`

  - `"compact-2026-01-12"`

  - `"computer-use-2025-11-24"`

  - `"mcp-tunnels-2026-06-22"`

  - `"structured-outputs-2025-11-13"`

  - `"task-budgets-2026-03-13"`

  - `"thinking-display-updates-2026-08-18"`

  - `"mid-conversation-output-config-2026-07-01"`

  - `"thinking-binding-controls-2026-08-01"`

  - `"mid-conversation-system-clear-at-2026-08-21"`

  - `"compact-2026-09-04"`

  - `"inline-tools-2026-09-15"`

  - `"mcp-client-2026-09-15"`

  - `"ce-plugins-2026-09-01"`

  - `"spend-limit-reads-2026-09-26"`

  - `"telemetry-destinations-2026-08-11"`

  - `"webhooks-2026-10-07"`

  - `"admin-user-sign-out-2026-10-08"`

  - `"message-threads-2026-08-12"`

  - `"analytics-usage-cost-2026-08-24"`

  - `"experimental-claude-tag-2026-10-21"`

  - `"admin-ip-allowlist-2026-10-22"`

  - `"ce-claude-code-managed-settings-2026-10-06"`

  - `"ce-connectors-2026-09-16"`

  - `"ce-project-tags-2026-10-09"`

  - `"efs-2026-10-01"`

  - `"google-managed-data-controls-2026-09-01"`

  - `"mcp-client-2026-11-21"`

  - `"platform-efs-attestation-2026-11-05"`

  - `"resumption-2026-10-08"`

  - `"thinking-display-titles-2026-12-01"`

  - `"user-profiles-billing-2026-10-01"`

- `"anthropic-workspace-id": optional string`

  Optional header to select the Workspace for this request. The value is a Workspace ID (for example, `wrkspc_011CZkZaBF1tNoB5wlCeusgy`).

  Only needed for credentials that can act on more than one Workspace. A credential that belongs to a specific Workspace may omit it; if sent, it must match that Workspace.
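
The header rules above can be sketched as a small helper that always sends the required beta value and adds the optional headers only when you supply them. This is a minimal sketch, not part of any SDK: `build_headers` and its parameters are hypothetical names, and the bearer authorization and comma-separated beta list follow the curl example on this page.

```python
from typing import Dict, Iterable, Optional

# The beta value that this endpoint requires.
REQUIRED_BETA = "google-managed-data-controls-2026-09-01"


def build_headers(
    api_key: str,
    version: Optional[str] = None,
    betas: Iterable[str] = (),
    workspace_id: Optional[str] = None,
) -> Dict[str, str]:
    """Hypothetical helper: assemble request headers for this endpoint."""
    # dict.fromkeys drops duplicates while keeping the original order.
    beta_values = list(dict.fromkeys([*betas, REQUIRED_BETA]))
    headers = {
        "Authorization": f"Bearer {api_key}",
        "anthropic-beta": ",".join(beta_values),
    }
    if version:
        headers["anthropic-version"] = version
    # Only needed for credentials that can act on more than one Workspace.
    if workspace_id:
        headers["anthropic-workspace-id"] = workspace_id
    return headers
```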

## Returns

- `BetaGoogleManagedDataControls object`

  A user profile's encryption key and storage bucket settings for Claude on Google Cloud's Agent Platform. Every user profile has one of these objects. You can read and update it, but not create or delete it.

  Keys and buckets are set for each region. A request's region depends on the Google endpoint it is sent to:

  - `us`: the US multi-region endpoint and the regional endpoint of every location whose name starts with `us-`.

  - `eu`: the EU multi-region endpoint and the regional endpoint of every location whose name starts with `europe-`.

  - `sg`: the `asia-southeast1` regional endpoint.

  - `global`: the global endpoint, wherever Google serves the request.

  Anthropic may add regions.

  - `type: "google_managed_data_controls"`

    Object type. Always `google_managed_data_controls`.

  - `bucket_label_value: string`

    The label value that every bucket set up for this profile must have. It never changes.

  - `cmek: BetaGoogleManagedCMEKControl`

    The customer-managed encryption key (CMEK) control: for each region, the key that is set from the end customer's Google Cloud KMS.

    - `BetaGoogleManagedCMEKDisabled object`

      The control is off and has no keys.

      - `type: "disabled"`

      - `retired_keys: array of BetaGoogleManagedRetiredKey`

        Keys that a region has retired, earliest `expires_at` first.

        - `expires_at: string`

          When this entry is removed, in RFC 3339 format.

          format: date-time

        - `external_key_id: string`

          The ID of the retired External Key (`ekey_...`).

        - `region: string`

          The code of the region that retired the key.

    - `BetaGoogleManagedCMEKEnabled object`

      The control is on and has a key for at least one region.

      - `type: "enabled"`

      - `external_key_ids: map[string]`

        The ID of the External Key configured for each region (`ekey_...`), keyed by region code. A region with no key is left out.

      - `retired_keys: array of BetaGoogleManagedRetiredKey`

        Keys that a region has retired, earliest `expires_at` first.

        - `expires_at: string`

          When this entry is removed, in RFC 3339 format.

          format: date-time

        - `external_key_id: string`

          The ID of the retired External Key (`ekey_...`).

        - `region: string`

          The code of the region that retired the key.

      - `status: map[BetaGoogleManagedCMEKRegionStatus]`

        Each region's status for the control, keyed by region code. A region that is not offered to your organization may have no entry, and Anthropic may add regions.

        - `BetaGoogleManagedCMEKRegionNotConfigured object`

          No key is set for this region.

          - `type: "not_configured"`

          - `effective_external_key_id: string or null`

            The ID of the External Key that the region applies now (`ekey_...`). While a replacement key is `pending` or `failed`, this is the previous key. `null` when the region applies no key.

        - `BetaGoogleManagedCMEKRegionPending object`

          The region is validating the configured key, or the key has passed validation and the region has not started to apply it.

          - `type: "pending"`

          - `effective_external_key_id: string or null`

            The ID of the External Key that the region applies now (`ekey_...`). While a replacement key is `pending` or `failed`, this is the previous key. `null` when the region applies no key.

          - `error: string or null`

            Why the latest validation attempt failed. `null` when no attempt has failed.

        - `BetaGoogleManagedCMEKRegionActive object`

          The configured key passed validation, and the region applies it.

          - `type: "active"`

          - `effective_external_key_id: string or null`

            The ID of the External Key that the region applies now (`ekey_...`). While a replacement key is `pending` or `failed`, this is the previous key. `null` when the region applies no key.

          - `error: string or null`

            Why Google Cloud KMS refused the region's latest use of the key. `null` when the region has no refusal to report. A `null` value does not confirm that the key works.

          - `last_checked_at: string or null`

            When the region last got a successful answer from Google Cloud KMS for the key, in RFC 3339 format. `null` when it has none to report.

            format: date-time

          - `validated_at: string`

            When the status last became `active`, in RFC 3339 format.

            format: date-time

        - `BetaGoogleManagedCMEKRegionFailed object`

          The region stopped retrying validation before the configured key passed. To restart validation, send a key for the region again; it can be the same key.

          - `type: "failed"`

          - `effective_external_key_id: string or null`

            The ID of the External Key that the region applies now (`ekey_...`). While a replacement key is `pending` or `failed`, this is the previous key. `null` when the region applies no key.

          - `error: string`

            Why the region cannot use the configured key.

        - `BetaGoogleManagedCMEKRegionSuspended object`

          Anthropic has withdrawn or paused its approval of customer-managed keys for this profile, so the region does not apply the control.

          - `type: "suspended"`

          - `effective_external_key_id: string or null`

            The ID of the External Key that the region applies now (`ekey_...`). While a replacement key is `pending` or `failed`, this is the previous key. `null` when the region applies no key.

  - `storage: BetaGoogleManagedStorageControl`

    The customer-owned storage control: for each region, the end customer's Cloud Storage bucket that is set for it.

    - `BetaGoogleManagedStorageDisabled object`

      The control is off and has no buckets.

      - `type: "disabled"`

      - `retired_buckets: array of BetaGoogleManagedRetiredBucket`

        Buckets that a region has retired, earliest `expires_at` first.

        - `bucket_name: string`

          The bucket's Cloud Storage name.

        - `expires_at: string`

          When this entry is removed, in RFC 3339 format.

          format: date-time

        - `project_number: string`

          The number of the Google Cloud project that holds the bucket, in decimal.

        - `region: string`

          The code of the region that retired the bucket.

    - `BetaGoogleManagedStorageEnabled object`

      The control is on and has a bucket for at least one region.

      - `type: "enabled"`

      - `buckets: map[BetaGoogleManagedStorageBucket]`

        The bucket configured for each region, keyed by region code. A region with no bucket is left out.

        - `bucket_name: string`

          The bucket's Cloud Storage name.

        - `kms_key_name: string or null`

          The resource name of the Cloud KMS key that the bucket uses by default to encrypt objects. `null` until the region has confirmed the bucket, and when the bucket has no default key.

        - `location: string or null`

          The bucket's location, as Cloud Storage reports it. `null` until the region has confirmed the bucket.

        - `project_id: string or null`

          The ID of the project that holds the bucket. `null` until the region has confirmed the bucket.

        - `project_number: string`

          The number of the Google Cloud project that holds the bucket, in decimal.

      - `retired_buckets: array of BetaGoogleManagedRetiredBucket`

        Buckets that a region has retired, earliest `expires_at` first.

        - `bucket_name: string`

          The bucket's Cloud Storage name.

        - `expires_at: string`

          When this entry is removed, in RFC 3339 format.

          format: date-time

        - `project_number: string`

          The number of the Google Cloud project that holds the bucket, in decimal.

        - `region: string`

          The code of the region that retired the bucket.

      - `status: map[BetaGoogleManagedStorageRegionStatus]`

        Each region's status for the control, keyed by region code. A region that is not offered to your organization may have no entry, and Anthropic may add regions.

        - `BetaGoogleManagedStorageRegionNotConfigured object`

          No bucket is set for this region.

          - `type: "not_configured"`

          - `effective_bucket: BetaGoogleManagedBucketReference or null`

            The bucket that the region applies now. While a replacement bucket is `pending` or `failed`, this is the previous bucket. `null` when the region applies no bucket.

            - `bucket_name: string`

              The bucket's Cloud Storage name.

            - `project_number: string`

              The number of the Google Cloud project that holds the bucket, in decimal.

        - `BetaGoogleManagedStorageRegionPending object`

          The region is verifying the configured bucket.

          - `type: "pending"`

          - `effective_bucket: BetaGoogleManagedBucketReference or null`

            The bucket that the region applies now. While a replacement bucket is `pending` or `failed`, this is the previous bucket. `null` when the region applies no bucket.

          - `failed_checks: array of BetaGoogleManagedStorageFailedCheck`

            The checks that the latest reported verification attempt failed. Empty when none has failed.

            - `check: "label_mismatch" or "location_mismatch" or "encryption" or 8 more`

              Which check failed, such as `label_mismatch` or `grant_mismatch`. Anthropic may add values.

              - `"label_mismatch"`

              - `"location_mismatch"`

              - `"encryption"`

              - `"versioning"`

              - `"bucket_settings"`

              - `"lifecycle_rules"`

              - `"deletion_policy"`

              - `"grant_mismatch"`

              - `"kms_key_refused"`

              - `"probe_failed"`

              - `"project_not_verified"`

            - `message: string`

              What failed and, where the end customer can fix it, what to change.

            - `role: "ingest" or "read" or "maintenance" or 2 more or null`

              When the check concerns one of the accounts that Anthropic uses to reach the bucket, the kind of access that account has, such as `ingest`. `null` for any other check. Anthropic may add values.

              - `"ingest"`

              - `"read"`

              - `"maintenance"`

              - `"media_erasure"`

              - `"verify"`

        - `BetaGoogleManagedStorageRegionActive object`

          The configured bucket passed verification, and the region applies it.

          - `type: "active"`

          - `effective_bucket: BetaGoogleManagedBucketReference or null`

            The bucket that the region applies now. While a replacement bucket is `pending` or `failed`, this is the previous bucket. `null` when the region applies no bucket.

          - `failed_checks: array of BetaGoogleManagedStorageFailedCheck`

            The checks that the latest reported daily verification failed. Empty when it passed.

            - `check: "label_mismatch" or "location_mismatch" or "encryption" or 8 more`

              Which check failed, such as `label_mismatch` or `grant_mismatch`. Anthropic may add values.

            - `message: string`

              What failed and, where the end customer can fix it, what to change.

            - `role: "ingest" or "read" or "maintenance" or 2 more or null`

              When the check concerns one of the accounts that Anthropic uses to reach the bucket, the kind of access that account has, such as `ingest`. `null` for any other check. Anthropic may add values.

          - `validated_at: string`

            When the status last became `active`, in RFC 3339 format.

            format: date-time

        - `BetaGoogleManagedStorageRegionFailed object`

          The region stopped retrying verification before the configured bucket passed. To restart verification, send a bucket for the region again; it can be the same bucket.

          - `type: "failed"`

          - `effective_bucket: BetaGoogleManagedBucketReference or null`

            The bucket that the region applies now. While a replacement bucket is `pending` or `failed`, this is the previous bucket. `null` when the region applies no bucket.

          - `failed_checks: array of BetaGoogleManagedStorageFailedCheck`

            The checks that the last reported verification attempt failed.

            - `check: "label_mismatch" or "location_mismatch" or "encryption" or 8 more`

              Which check failed, such as `label_mismatch` or `grant_mismatch`. Anthropic may add values.

            - `message: string`

              What failed and, where the end customer can fix it, what to change.

            - `role: "ingest" or "read" or "maintenance" or 2 more or null`

              When the check concerns one of the accounts that Anthropic uses to reach the bucket, the kind of access that account has, such as `ingest`. `null` for any other check. Anthropic may add values.

        - `BetaGoogleManagedStorageRegionSuspended object`

          Anthropic has withdrawn or paused its approval of customer-owned storage for this profile, so the region does not apply the control.

          - `type: "suspended"`

          - `effective_bucket: BetaGoogleManagedBucketReference or null`

            The bucket that the region applies now. While a replacement bucket is `pending` or `failed`, this is the previous bucket. `null` when the region applies no bucket.

  - `updated_at: string`

    When an update last changed a control or a region's status last changed, in RFC 3339 format. The following do not count: a region's status changing to or from `suspended`, a change to `last_checked_at` alone, and the removal of a retired entry.

    format: date-time

  - `user_profile_id: string`

    The ID of the user profile that these controls belong to (`uprof_...`).
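
The endpoint-to-region rules described for this object can be sketched as a lookup. `region_for_location` is a hypothetical helper, and it assumes that your code identifies the US multi-region, EU multi-region, and global endpoints with the strings `us`, `eu`, and `global`.

```python
from typing import Optional


def region_for_location(location: str) -> Optional[str]:
    """Hypothetical helper: map an endpoint location to a region code."""
    # Assumption: multi-region and global endpoints are named by these strings.
    if location in ("us", "eu", "global"):
        return location
    if location.startswith("us-"):
        return "us"
    if location.startswith("europe-"):
        return "eu"
    if location == "asia-southeast1":
        return "sg"
    # No documented region code matches this location.
    return None


print(region_for_location("asia-southeast1"))  # sg
```

Returning `None` instead of raising lets the caller decide how to treat unlisted locations, since Anthropic may add regions.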
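
The key configured for a region (`external_key_ids`) can differ from the key that the region applies now (`effective_external_key_id`). The sketch below compares the two for each region. `describe_cmek`, its output fields, and the sample key IDs are hypothetical; the input field names come from the `cmek` schema above.

```python
from typing import Any, Dict


def describe_cmek(cmek: Dict[str, Any]) -> Dict[str, Dict[str, Any]]:
    """Hypothetical helper: compare configured and effective keys by region."""
    # Only the enabled variant has `status` and `external_key_ids`.
    if cmek["type"] != "enabled":
        return {}
    report = {}
    for region, status in cmek["status"].items():
        configured = cmek["external_key_ids"].get(region)
        effective = status["effective_external_key_id"]
        report[region] = {
            "state": status["type"],
            "configured": configured,
            "effective": effective,
            # A pending or failed replacement leaves the previous key in effect.
            "on_previous_key": status["type"] in ("pending", "failed")
            and effective is not None
            and effective != configured,
            # `not_configured` and `suspended` statuses have no `error` field.
            "error": status.get("error"),
        }
    return report


# Hypothetical data: a replacement key is still being validated in `us`.
sample_cmek = {
    "type": "enabled",
    "external_key_ids": {"us": "ekey_new"},
    "retired_keys": [],
    "status": {
        "us": {"type": "pending", "effective_external_key_id": "ekey_old", "error": None},
        "eu": {"type": "not_configured", "effective_external_key_id": None},
    },
}
print(describe_cmek(sample_cmek)["us"]["on_previous_key"])  # True
```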
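
An `active` storage region can still report `failed_checks` from its daily verification, so the status type alone may hide a problem. As a minimal sketch, the hypothetical helper `storage_failures` collects failed checks from every region; the sample bucket and message are placeholders, not real API output.

```python
from typing import Any, Dict, List, Optional, Tuple

# (region, status type, check, role, message)
Failure = Tuple[str, str, str, Optional[str], str]


def storage_failures(storage: Dict[str, Any]) -> List[Failure]:
    """Hypothetical helper: list failed checks across all regions."""
    if storage["type"] != "enabled":
        return []
    failures: List[Failure] = []
    for region in sorted(storage["status"]):
        status = storage["status"][region]
        # Only `pending`, `active`, and `failed` statuses carry `failed_checks`.
        for item in status.get("failed_checks", []):
            # Keep `check` and `role` as plain strings; new values may appear.
            failures.append(
                (region, status["type"], item["check"], item["role"], item["message"])
            )
    return failures


# Hypothetical data, trimmed to the status fields relevant here.
sample_storage = {
    "type": "enabled",
    "status": {
        "us": {
            "type": "active",
            "effective_bucket": {"bucket_name": "example-bucket", "project_number": "123"},
            "failed_checks": [
                {"check": "grant_mismatch", "role": "ingest", "message": "placeholder"}
            ],
        },
        "eu": {"type": "not_configured", "effective_bucket": None},
    },
}
print(len(storage_failures(sample_storage)))  # 1
```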

## Example

```bash
# Set USER_PROFILE_ID (uprof_...) and ANTHROPIC_API_KEY before running.
curl "https://api.anthropic.com/v1/user_profiles/$USER_PROFILE_ID/providers/google/data_controls" \
    -H 'anthropic-version: 2026-10-21' \
    -H 'anthropic-beta: user-profiles-2026-09-04,google-managed-data-controls-2026-09-01' \
    -H "Authorization: Bearer $ANTHROPIC_API_KEY"
```
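
The same request can be sketched with the Python standard library. The URL and headers mirror the curl command above; `build_request`, `get_data_controls`, and the 30-second timeout are assumptions for illustration, not SDK functions.

```python
import json
import urllib.parse
import urllib.request
from typing import Any, Dict

BASE_URL = "https://api.anthropic.com"


def build_request(user_profile_id: str, api_key: str) -> urllib.request.Request:
    """Hypothetical helper: build the GET request without sending it."""
    # Percent-encode the ID so it stays a single path segment.
    profile = urllib.parse.quote(user_profile_id, safe="")
    url = f"{BASE_URL}/v1/user_profiles/{profile}/providers/google/data_controls"
    headers = {
        "anthropic-version": "2026-10-21",
        "anthropic-beta": "user-profiles-2026-09-04,google-managed-data-controls-2026-09-01",
        "Authorization": f"Bearer {api_key}",
    }
    return urllib.request.Request(url, headers=headers, method="GET")


def get_data_controls(user_profile_id: str, api_key: str) -> Dict[str, Any]:
    """Hypothetical helper: send the request and decode the JSON body."""
    request = build_request(user_profile_id, api_key)
    # urlopen raises urllib.error.HTTPError for error responses such as 4xx and 5xx.
    with urllib.request.urlopen(request, timeout=30) as response:  # assumed timeout
        return json.load(response)
```

For example, call `get_data_controls(os.environ["USER_PROFILE_ID"], os.environ["ANTHROPIC_API_KEY"])` after importing `os`.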

### Response (200)

```json
{
  "bucket_label_value": "2f6d8c3a-91b4-4e57-8a0c-d5e1f7b3a924",
  "cmek": {
    "retired_keys": [
      {
        "expires_at": "2026-09-29T09:14:03Z",
        "external_key_id": "ekey_01SDCCSbTxrXDpWc1phhtcfK",
        "region": "us"
      }
    ],
    "type": "disabled"
  },
  "storage": {
    "retired_buckets": [],
    "type": "disabled"
  },
  "type": "google_managed_data_controls",
  "updated_at": "2026-08-30T09:14:03Z",
  "user_profile_id": "uprof_011CZkZCu8hGbp5mYRQgUmz9"
}
```
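
As this response shows, a disabled control can still list retired entries. The sketch below merges retired keys and buckets into one list ordered by `expires_at`, using the relevant fields of the response above. `parse_rfc3339` and `retired_entries` are hypothetical helpers, and the parser assumes timestamps shaped like the ones shown.

```python
from datetime import datetime
from typing import Any, Dict, List, Tuple


def parse_rfc3339(value: str) -> datetime:
    """Hypothetical helper: parse a timestamp such as 2026-09-29T09:14:03Z."""
    # Python versions before 3.11 do not accept the "Z" suffix in fromisoformat.
    return datetime.fromisoformat(value.replace("Z", "+00:00"))


def retired_entries(controls: Dict[str, Any]) -> List[Tuple[datetime, str, str]]:
    """Hypothetical helper: (expires_at, region, key ID or bucket name), earliest first."""
    # Both the enabled and disabled variants include the retired lists.
    entries = [
        (parse_rfc3339(key["expires_at"]), key["region"], key["external_key_id"])
        for key in controls["cmek"]["retired_keys"]
    ]
    entries += [
        (parse_rfc3339(bucket["expires_at"]), bucket["region"], bucket["bucket_name"])
        for bucket in controls["storage"]["retired_buckets"]
    ]
    return sorted(entries)


controls = {
    "cmek": {
        "retired_keys": [
            {
                "expires_at": "2026-09-29T09:14:03Z",
                "external_key_id": "ekey_01SDCCSbTxrXDpWc1phhtcfK",
                "region": "us",
            }
        ],
        "type": "disabled",
    },
    "storage": {"retired_buckets": [], "type": "disabled"},
}
for expires_at, region, name in retired_entries(controls):
    # 2026-09-29T09:14:03+00:00 us ekey_01SDCCSbTxrXDpWc1phhtcfK
    print(expires_at.isoformat(), region, name)
```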