---
title: Get Google-Managed Project Data Controls
url: https://platform.claude.com/docs/en/api/beta/organization/providers/google/projects/data_controls/retrieve
---

# Get Google-Managed Project Data Controls

**GET** `/v1/organizations/providers/google/projects/{project_number}/data_controls`

Get the encryption keys and storage buckets that a Google Cloud project uses for Claude on Google Cloud's Agent Platform, along with each region's status.

Your organization must have proved that it owns the project.

## Path parameters

- `project_number: string`

  The Google Cloud project's number, such as `123456789012`, not its project ID.
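
Because the project number and the project ID are easy to confuse, a client can check the value before it builds the path. This is a minimal sketch: `data_controls_path` is a hypothetical helper, and it assumes that an all-digit string is a project number.

```python
import re


def data_controls_path(project_number: str) -> str:
    """Hypothetical helper: build the request path for one project."""
    # Assumption: a project number contains only decimal digits, so any
    # other value is probably a project ID passed by mistake.
    if not re.fullmatch(r"[0-9]+", project_number):
        raise ValueError(f"expected a project number, got {project_number!r}")
    return f"/v1/organizations/providers/google/projects/{project_number}/data_controls"
```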

## Headers

- `"anthropic-version": optional string`

  The version of the Claude API you want to use.

  Read more in the [versioning and version history documentation](https://platform.claude.com/docs/en/api/versioning?sdk=http).

- `"anthropic-beta": array of AnthropicBeta`

  This endpoint is in beta: requests must send `google-managed-data-controls-2026-09-01` in this header.

  - `string`

  - `"computer-use-2024-10-22"`

  - `"computer-use-2025-01-24"`

  - `"output-128k-2025-02-19"`

  - `"mcp-client-2025-04-04"`

  - `"mcp-client-2025-11-20"`

  - `"dev-full-thinking-2025-05-14"`

  - `"interleaved-thinking-2025-05-14"`

  - `"code-execution-2025-05-22"`

  - `"context-1m-2025-08-07"`

  - `"context-management-2025-06-27"`

  - `"model-context-window-exceeded-2025-08-26"`

  - `"fast-mode-2026-02-01"`

  - `"output-300k-2026-03-24"`

  - `"user-profiles-2026-03-24"`

  - `"user-profiles-2026-08-18"`

  - `"user-profiles-2026-09-04"`

  - `"advisor-tool-2026-03-01"`

  - `"managed-agents-2026-04-01"`

  - `"dreaming-2026-04-21"`

  - `"thinking-token-count-2026-05-13"`

  - `"server-side-fallback-2026-06-01"`

  - `"server-side-fallback-2026-07-01"`

  - `"fallback-credit-2026-06-01"`

  - `"fallback-credit-2026-07-01"`

  - `"agent-memory-2026-07-22"`

  - `"mid-conversation-tool-changes-2026-07-01"`

  - `"compact-2026-01-12"`

  - `"computer-use-2025-11-24"`

  - `"mcp-tunnels-2026-06-22"`

  - `"structured-outputs-2025-11-13"`

  - `"task-budgets-2026-03-13"`

  - `"thinking-display-updates-2026-08-18"`

  - `"mid-conversation-output-config-2026-07-01"`

  - `"thinking-binding-controls-2026-08-01"`

  - `"mid-conversation-system-clear-at-2026-08-21"`

  - `"compact-2026-09-04"`

  - `"inline-tools-2026-09-15"`

  - `"mcp-client-2026-09-15"`

  - `"ce-plugins-2026-09-01"`

  - `"spend-limit-reads-2026-09-26"`

  - `"telemetry-destinations-2026-08-11"`

  - `"webhooks-2026-10-07"`

  - `"admin-user-sign-out-2026-10-08"`

  - `"message-threads-2026-08-12"`

  - `"analytics-usage-cost-2026-08-24"`

  - `"experimental-claude-tag-2026-10-21"`

  - `"admin-ip-allowlist-2026-10-22"`

  - `"ce-claude-code-managed-settings-2026-10-06"`

  - `"ce-connectors-2026-09-16"`

  - `"ce-project-tags-2026-10-09"`

  - `"efs-2026-10-01"`

  - `"google-managed-data-controls-2026-09-01"`

  - `"mcp-client-2026-11-21"`

  - `"platform-efs-attestation-2026-11-05"`

  - `"resumption-2026-10-08"`

  - `"thinking-display-titles-2026-12-01"`

  - `"user-profiles-billing-2026-10-01"`
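
One way to make sure that every request carries the required beta is to build the header value in a single place. In this sketch, `beta_header` is a hypothetical helper, and it assumes that several beta names are sent as one comma-separated `anthropic-beta` value.

```python
# The beta that this endpoint requires.
REQUIRED_BETA = "google-managed-data-controls-2026-09-01"


def beta_header(*extra: str) -> str:
    """Hypothetical helper: return a value for the anthropic-beta header."""
    # dict.fromkeys drops duplicates and keeps insertion order, so the
    # required beta always comes first and appears only once.
    names = dict.fromkeys((REQUIRED_BETA, *extra))
    # Assumption: multiple betas are joined with commas.
    return ",".join(names)
```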

## Returns

- `BetaGoogleManagedProjectDataControls object`

  A Google Cloud project's encryption key and storage bucket settings for Claude on Google Cloud's Agent Platform. Your organization has one of these objects for each Google Cloud project that it has proved it owns. You can read and update it, but not create or delete it.

  Keys and buckets are set for each region. A request's region depends on the Google endpoint it is sent to:

  - `us` is the US multi-region endpoint and the regional endpoint of every location whose name starts with `us-`.

  - `eu` is the EU multi-region endpoint and the regional endpoint of every location whose name starts with `europe-`.

  - `sg` is the `asia-southeast1` regional endpoint.

  - `global` is the global endpoint, wherever Google serves the request.

  Anthropic may add regions.

  - `type: "google_managed_project_data_controls"`

    Object type. Always `google_managed_project_data_controls`.

    default: google_managed_project_data_controls

  - `cmek: BetaGoogleManagedProjectCMEKControl`

    The customer-managed encryption key control: the Google Cloud KMS key that you set for each region. It covers the project's requests that name no user profile, and those that name a user profile with no key of its own for the project.

    - `BetaGoogleManagedProjectCMEKDisabled object`

      The control is off and has no keys.

      - `type: "disabled"`

        default: disabled

      - `retired_keys: array of BetaGoogleManagedProjectRetiredKey`

        Keys that a region has retired, earliest `expires_at` first.

        - `expires_at: string`

          When this entry is removed, in RFC 3339 format.

          format: date-time

        - `external_key_id: string`

          The ID of the retired External Key (`ekey_...`).

        - `region: string`

          The code of the region that retired the key.

    - `BetaGoogleManagedProjectCMEKEnabled object`

      The control is on and has a key for at least one region.

      - `type: "enabled"`

        default: enabled

      - `external_key_ids: map[string]`

        The ID of the External Key configured for each region (`ekey_...`), keyed by region code. A region with no key is left out.

      - `retired_keys: array of BetaGoogleManagedProjectRetiredKey`

        Keys that a region has retired, earliest `expires_at` first.

        - `expires_at: string`

          When this entry is removed, in RFC 3339 format.

          format: date-time

        - `external_key_id: string`

          The ID of the retired External Key (`ekey_...`).

        - `region: string`

          The code of the region that retired the key.

      - `status: map[BetaGoogleManagedProjectCMEKRegionStatus]`

        Each region's status for the control, keyed by region code. A region that is not offered to your organization may have no entry, and Anthropic may add regions.

        - `BetaGoogleManagedProjectCMEKRegionNotConfigured object`

          No key is set for this region.

          - `type: "not_configured"`

            default: not_configured

          - `effective_external_key_id: string or null`

            The ID of the External Key that the region applies now (`ekey_...`). While a replacement key is `pending` or `failed`, this is the previous key. `null` when the region applies no key.

        - `BetaGoogleManagedProjectCMEKRegionPending object`

          The region is validating the configured key, or the key has passed validation and the region has not started to apply it.

          - `type: "pending"`

            default: pending

          - `effective_external_key_id: string or null`

            The ID of the External Key that the region applies now (`ekey_...`). While a replacement key is `pending` or `failed`, this is the previous key. `null` when the region applies no key.

          - `error: string or null`

            Why the latest validation attempt failed. `null` when no attempt has failed.

        - `BetaGoogleManagedProjectCMEKRegionActive object`

          The configured key passed validation, and the region applies it.

          - `type: "active"`

            default: active

          - `effective_external_key_id: string or null`

            The ID of the External Key that the region applies now (`ekey_...`). While a replacement key is `pending` or `failed`, this is the previous key. `null` when the region applies no key.

          - `error: string or null`

            Why Google Cloud KMS refused the region's latest use of the key. `null` when the region has no refusal to report. A `null` does not mean that the key works.

          - `last_checked_at: string or null`

            When the region last received a successful response from Google Cloud KMS for the key, in RFC 3339 format. `null` when it has none to report.

            format: date-time

          - `validated_at: string`

            When the status last became `active`, in RFC 3339 format.

            format: date-time

        - `BetaGoogleManagedProjectCMEKRegionFailed object`

          The region stopped retrying validation before the configured key passed. To restart validation, send a key for the region again; it can be the same key.

          - `type: "failed"`

            default: failed

          - `effective_external_key_id: string or null`

            The ID of the External Key that the region applies now (`ekey_...`). While a replacement key is `pending` or `failed`, this is the previous key. `null` when the region applies no key.

          - `error: string`

            Why the region cannot use the configured key.

        - `BetaGoogleManagedProjectCMEKRegionSuspended object`

          Anthropic has withdrawn or paused its approval of customer-managed keys for this project, so the region does not apply the control.

          - `type: "suspended"`

            default: suspended

          - `effective_external_key_id: string or null`

            The ID of the External Key that the region applies now (`ekey_...`). While a replacement key is `pending` or `failed`, this is the previous key. `null` when the region applies no key.

  - `project_number: string`

    The number of the Google Cloud project that these controls belong to, in decimal.

  - `storage: BetaGoogleManagedProjectStorageControl`

    The customer-owned storage control: the Cloud Storage bucket that you set for each region. It covers the project's requests that name no user profile, and those that name a user profile with no bucket of its own for the project.

    - `BetaGoogleManagedProjectStorageDisabled object`

      The control is off and has no buckets.

      - `type: "disabled"`

        default: disabled

      - `retired_buckets: array of BetaGoogleManagedProjectRetiredBucket`

        Buckets that a region has retired, earliest `expires_at` first.

        - `bucket_name: string`

          The bucket's Cloud Storage name.

        - `expires_at: string`

          When this entry is removed, in RFC 3339 format.

          format: date-time

        - `project_number: string`

          The number of the Google Cloud project that holds the bucket, in decimal.

        - `region: string`

          The code of the region that retired the bucket.

    - `BetaGoogleManagedProjectStorageEnabled object`

      The control is on and has a bucket for at least one region.

      - `type: "enabled"`

        default: enabled

      - `buckets: map[BetaGoogleManagedProjectStorageBucket]`

        The bucket configured for each region, keyed by region code. A region with no bucket is left out.

        - `bucket_name: string`

          The bucket's Cloud Storage name.

        - `kms_key_name: string or null`

          The resource name of the Cloud KMS key that the bucket uses by default to encrypt objects. `null` until the region has confirmed the bucket, or when the bucket has no default key.

        - `location: string or null`

          The bucket's location, as Cloud Storage reports it. `null` until the region has confirmed the bucket.

        - `project_id: string or null`

          The ID of the project that holds the bucket. `null` until the region has confirmed the bucket.

        - `project_number: string`

          The number of the Google Cloud project that holds the bucket, in decimal.

      - `retired_buckets: array of BetaGoogleManagedProjectRetiredBucket`

        Buckets that a region has retired, earliest `expires_at` first.

        - `bucket_name: string`

          The bucket's Cloud Storage name.

        - `expires_at: string`

          When this entry is removed, in RFC 3339 format.

          format: date-time

        - `project_number: string`

          The number of the Google Cloud project that holds the bucket, in decimal.

        - `region: string`

          The code of the region that retired the bucket.

      - `status: map[BetaGoogleManagedProjectStorageRegionStatus]`

        Each region's status for the control, keyed by region code. A region that is not offered to your organization may have no entry, and Anthropic may add regions.

        - `BetaGoogleManagedProjectStorageRegionNotConfigured object`

          No bucket is set for this region.

          - `type: "not_configured"`

            default: not_configured

          - `effective_bucket: BetaGoogleManagedProjectEffectiveBucket or null`

            The bucket that the region applies now. While a replacement bucket is `pending` or `failed`, this is the previous bucket. `null` when the region applies no bucket.

            - `bucket_name: string`

              The bucket's Cloud Storage name.

            - `project_number: string`

              The number of the Google Cloud project that holds the bucket, in decimal.

        - `BetaGoogleManagedProjectStorageRegionPending object`

          The region is verifying the configured bucket.

          - `type: "pending"`

            default: pending

          - `effective_bucket: BetaGoogleManagedProjectEffectiveBucket or null`

            The bucket that the region applies now. While a replacement bucket is `pending` or `failed`, this is the previous bucket. `null` when the region applies no bucket.

          - `failed_checks: array of BetaGoogleManagedProjectStorageFailedCheck`

            The checks that the latest reported verification attempt failed. Empty when none has failed.

            - `check: "bucket_settings" or "deletion_policy" or "encryption" or 8 more`

              Which check failed, such as `label_mismatch` or `grant_mismatch`. Anthropic may add values.

              - `"bucket_settings"`

              - `"deletion_policy"`

              - `"encryption"`

              - `"grant_mismatch"`

              - `"kms_key_refused"`

              - `"label_mismatch"`

              - `"lifecycle_rules"`

              - `"location_mismatch"`

              - `"probe_failed"`

              - `"project_not_verified"`

              - `"versioning"`

            - `message: string`

              What failed and, where you can fix it, what to change.

            - `role: "ingest" or "maintenance" or "media_erasure" or 2 more or null`

              For a check that concerns one of the accounts Anthropic uses to reach the bucket, the kind of access that account has, such as `ingest`. `null` for any other check. Anthropic may add values.

              - `"ingest"`

              - `"maintenance"`

              - `"media_erasure"`

              - `"read"`

              - `"verify"`

        - `BetaGoogleManagedProjectStorageRegionActive object`

          The configured bucket passed verification, and the region applies it.

          - `type: "active"`

            default: active

          - `effective_bucket: BetaGoogleManagedProjectEffectiveBucket or null`

            The bucket that the region applies now. While a replacement bucket is `pending` or `failed`, this is the previous bucket. `null` when the region applies no bucket.

          - `failed_checks: array of BetaGoogleManagedProjectStorageFailedCheck`

            The checks that the latest reported daily verification failed. Empty when it passed.

            - `check: "bucket_settings" or "deletion_policy" or "encryption" or 8 more`

              Which check failed, such as `label_mismatch` or `grant_mismatch`. Anthropic may add values.

            - `message: string`

              What failed and, where you can fix it, what to change.

            - `role: "ingest" or "maintenance" or "media_erasure" or 2 more or null`

              For a check that concerns one of the accounts Anthropic uses to reach the bucket, the kind of access that account has, such as `ingest`. `null` for any other check. Anthropic may add values.

          - `validated_at: string`

            When the status last became `active`, in RFC 3339 format.

            format: date-time

        - `BetaGoogleManagedProjectStorageRegionFailed object`

          The region stopped retrying verification before the configured bucket passed. To restart verification, send a bucket for the region again; it can be the same bucket.

          - `type: "failed"`

            default: failed

          - `effective_bucket: BetaGoogleManagedProjectEffectiveBucket or null`

            The bucket that the region applies now. While a replacement bucket is `pending` or `failed`, this is the previous bucket. `null` when the region applies no bucket.

          - `failed_checks: array of BetaGoogleManagedProjectStorageFailedCheck`

            The checks that the last reported verification attempt failed.

            - `check: "bucket_settings" or "deletion_policy" or "encryption" or 8 more`

              Which check failed, such as `label_mismatch` or `grant_mismatch`. Anthropic may add values.

            - `message: string`

              What failed and, where you can fix it, what to change.

            - `role: "ingest" or "maintenance" or "media_erasure" or 2 more or null`

              For a check that concerns one of the accounts Anthropic uses to reach the bucket, the kind of access that account has, such as `ingest`. `null` for any other check. Anthropic may add values.

        - `BetaGoogleManagedProjectStorageRegionSuspended object`

          Anthropic has withdrawn or paused its approval of customer-owned storage for this project, so the region does not apply the control.

          - `type: "suspended"`

            default: suspended

          - `effective_bucket: BetaGoogleManagedProjectEffectiveBucket or null`

            The bucket that the region applies now. While a replacement bucket is `pending` or `failed`, this is the previous bucket. `null` when the region applies no bucket.

  - `updated_at: string`

    When an update last changed a control, or a region's status last changed, in RFC 3339 format. This value does not change when a region's status moves to or from `suspended`, when only `last_checked_at` changes, or when a retired entry is removed.

    format: date-time
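
The region rules and `effective_external_key_id` together tell you which project-level key a region applies to a request. This is a minimal sketch: `region_for_location` and `applied_key_id` are hypothetical helpers, and it assumes that you label the multi-region and global endpoints `us`, `eu`, and `global`. It ignores user profiles that have their own key.

```python
from typing import Optional


def region_for_location(location: str) -> Optional[str]:
    """Hypothetical helper: map an endpoint location to a region code."""
    # Assumption: multi-region and global endpoints are passed by these labels.
    if location in ("us", "eu", "global"):
        return location
    if location.startswith("us-"):
        return "us"
    if location.startswith("europe-"):
        return "eu"
    if location == "asia-southeast1":
        return "sg"
    # No documented region matches; Anthropic may add regions.
    return None


def applied_key_id(controls: dict, location: str) -> Optional[str]:
    """Hypothetical helper: return the key the region applies now, or None."""
    cmek = controls["cmek"]
    # A disabled control has no keys and no status map.
    if cmek["type"] != "enabled":
        return None
    # A region may have no entry in the status map.
    status = cmek["status"].get(region_for_location(location))
    return status["effective_external_key_id"] if status else None
```

The sketch reads `effective_external_key_id` rather than `external_key_ids` because the two can differ: while a replacement key is `pending` or `failed`, the region still applies the previous key.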

## Example

```bash
# Set PROJECT_NUMBER to the project's number (not its ID) and ANTHROPIC_API_KEY to your key.
curl "https://api.anthropic.com/v1/organizations/providers/google/projects/$PROJECT_NUMBER/data_controls" \
    -H 'anthropic-version: 2026-10-21' \
    -H 'anthropic-beta: google-managed-data-controls-2026-09-01' \
    -H "Authorization: Bearer $ANTHROPIC_API_KEY"
```
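
The same request can be sketched with the Python standard library. The URL and headers are copied from the `curl` command; `build_request`, `get_data_controls`, and the 30-second timeout are assumptions for illustration.

```python
import json
import os
import urllib.request


def build_request(project_number: str, api_key: str) -> urllib.request.Request:
    """Hypothetical helper: build the GET request without sending it."""
    url = (
        "https://api.anthropic.com/v1/organizations/providers/google/"
        f"projects/{project_number}/data_controls"
    )
    headers = {
        "anthropic-version": "2026-10-21",
        "anthropic-beta": "google-managed-data-controls-2026-09-01",
        "Authorization": f"Bearer {api_key}",
    }
    return urllib.request.Request(url, headers=headers, method="GET")


def get_data_controls(project_number: str) -> dict:
    """Hypothetical helper: send the request and decode the JSON body."""
    request = build_request(project_number, os.environ["ANTHROPIC_API_KEY"])
    # The timeout is an assumed value; urlopen raises HTTPError on error statuses.
    with urllib.request.urlopen(request, timeout=30) as response:
        return json.load(response)
```

For example, `get_data_controls("123456789012")` would return the response body as a dictionary.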

### Response (200)

```json
{
  "cmek": {
    "retired_keys": [
      {
        "expires_at": "2019-12-27T18:11:19.117Z",
        "external_key_id": "ekey_01SDCCSbTxrXDpWc1phhtcfK",
        "region": "us"
      }
    ],
    "type": "disabled"
  },
  "project_number": "123456789012",
  "storage": {
    "retired_buckets": [
      {
        "bucket_name": "bucket_name",
        "expires_at": "2019-12-27T18:11:19.117Z",
        "project_number": "project_number",
        "region": "us"
      }
    ],
    "type": "disabled"
  },
  "type": "google_managed_project_data_controls",
  "updated_at": "2019-12-27T18:11:19.117Z"
}
```
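
Once the response is decoded, a client might scan both controls for regions that need attention. This is a minimal sketch: `find_problems` is a hypothetical helper, and treating any reported error, failed check, or `failed` or `suspended` status as a problem is an assumed policy.

```python
def find_problems(controls: dict) -> list:
    """Hypothetical helper: return (control, region, status, detail) tuples."""
    problems = []
    for name in ("cmek", "storage"):
        control = controls[name]
        # Only an enabled control has a per-region status map.
        if control["type"] != "enabled":
            continue
        for region, status in sorted(control["status"].items()):
            # Storage statuses report failed_checks; CMEK statuses report error.
            # Neither field is present on every status type, so use get().
            details = [
                f"{check['check']}: {check['message']}"
                for check in status.get("failed_checks", [])
            ]
            if status.get("error"):
                details.append(status["error"])
            # Assumed policy: flag these statuses even when they carry no detail.
            if not details and status["type"] in ("failed", "suspended"):
                details.append("no detail reported")
            for detail in details:
                problems.append((name, region, status["type"], detail))
    return problems
```

The sketch also inspects `active` regions, since they can report a Google Cloud KMS refusal or a failed daily verification. An empty result is not proof of health: a `null` `error` does not mean that the key works.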