---
title: Get Invite
url: https://platform.claude.com/docs/en/api/beta/organization/invites/retrieve
---

# Get Invite

**GET** `/v1/organizations/invites/{invite_id}`

Retrieve an Invite by its ID.

## Path parameters

- `invite_id: string`

  ID of the Invite.

## Headers

- `"anthropic-version": optional string`

  The version of the Claude API you want to use.

  Read more about [versioning and our version history](https://platform.claude.com/docs/en/api/versioning?sdk=http).

## Returns

- `BetaOrganizationInvite object`

  - `type: "invite"`

    Object type.

    For Invites, this is always `"invite"`.

    default: invite

  - `id: string`

    ID of the Invite.

  - `accepted_at: string or null`

    RFC 3339 datetime string indicating when the Invite was accepted, or null if it hasn't been accepted.

    format: date-time

  - `created_by: BetaOrganizationInviteActor or null`

    Who sent the Invite: a User, a service account, an Admin API key, an API key, or Anthropic staff. Null if the sender isn't recorded.

    - `BetaOrganizationInviteUserActor object`

      - `type: "user_actor"`

        Actor type. Always `"user_actor"` for a User.

        default: user_actor

      - `user_id: string`

        ID of the User who sent the Invite.

    - `BetaOrganizationInviteServiceAccountActor object`

      - `type: "service_account_actor"`

        Actor type. Always `"service_account_actor"` for a service account.

        default: service_account_actor

      - `service_account_id: string`

        ID of the service account that sent the Invite.

    - `BetaOrganizationInviteAdminAPIKeyActor object`

      - `type: "admin_api_key_actor"`

        Actor type. Always `"admin_api_key_actor"` for an Admin API key.

        default: admin_api_key_actor

      - `admin_api_key_id: string`

        ID of the Admin API key that sent the Invite.

    - `BetaOrganizationInviteAPIActor object`

      - `type: "api_actor"`

        Actor type. Always `"api_actor"` for an API key.

        default: api_actor

      - `api_key_id: string`

        ID of the API key that sent the Invite.

    - `BetaOrganizationInviteAnthropicActor object`

      - `type: "anthropic_actor"`

        Actor type. Always `"anthropic_actor"` for Anthropic staff.

        default: anthropic_actor

      - `email_address: unknown or null`

        Always null. Anthropic staff aren't named.

  - `email: string`

    Email of the User being invited.

  - `expires_at: string`

    RFC 3339 datetime string indicating when the Invite expires.

    format: date-time

  - `invited_at: string`

    RFC 3339 datetime string indicating when the Invite was created.

    format: date-time

  - `rbac_group_ids: array of string`

    IDs of the RBAC groups recorded on the Invite (Claude Enterprise organizations), which are assigned to the User when the Invite is accepted. `[]` when there are none.

  - `role: BetaOrganizationRole`

    Organization role of the User.

    - `"admin"`

    - `"billing"`

    - `"claude_code_user"`

    - `"developer"`

    - `"managed"`

    - `"membership_admin"`

    - `"owner"`

    - `"primary_owner"`

    - `"user"`

  - `status: "accepted" or "deleted" or "expired" or "pending"`

    Status of the Invite.

    - `"accepted"`

    - `"deleted"`

    - `"expired"`

    - `"pending"`
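
Because `created_by` is a union discriminated by its `type` field, the sender's ID lives under a different key for each variant. The following is a minimal sketch of that mapping. The `sender_id_field` helper and its return codes are hypothetical, and it assumes a null `created_by` is passed in as the literal string `null`.

```bash
# Hypothetical helper: print the name of the created_by field that holds
# the sender's ID for a given created_by.type value.
# Returns 1 when no ID is available and 2 for an unrecognized type.
sender_id_field() {
  case "$1" in
    user_actor) echo "user_id" ;;
    service_account_actor) echo "service_account_id" ;;
    admin_api_key_actor) echo "admin_api_key_id" ;;
    api_actor) echo "api_key_id" ;;
    # Anthropic staff aren't named. Assumption: "null" means no recorded sender.
    anthropic_actor | null) return 1 ;;
    *)
      echo "unrecognized actor type: $1" >&2
      return 2
      ;;
  esac
}

sender_id_field user_actor # prints user_id
```

If you parse the response with `jq`, `jq -r '.created_by.type'` prints `null` when `created_by` is null, which matches the input the helper expects. Keeping "no ID" separate from "unrecognized type" lets a script notice a variant it doesn't handle yet.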

## Example

```bash
# Requires INVITE_ID and ANTHROPIC_API_KEY to be set in the environment.
curl "https://api.anthropic.com/v1/organizations/invites/$INVITE_ID" \
    -H 'anthropic-version: 2026-10-21' \
    -H "Authorization: Bearer $ANTHROPIC_API_KEY"
```
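
By default, `curl` exits with status 0 even when the server responds with an HTTP error, so a script may want to check the status code itself. The following is a minimal sketch that wraps the same request. The `get_invite` helper is hypothetical, and treating every status other than 200 as a failure is an assumption.

```bash
# Hypothetical helper: print the Invite JSON on success, fail otherwise.
get_invite() {
  local invite_id="$1"
  local response http_code body

  # Append the HTTP status code on its own line after the response body.
  response=$(curl --silent --show-error --write-out '\n%{http_code}' \
    "https://api.anthropic.com/v1/organizations/invites/$invite_id" \
    -H 'anthropic-version: 2026-10-21' \
    -H "Authorization: Bearer ${ANTHROPIC_API_KEY:?must be set}") || return 1

  http_code=$(printf '%s\n' "$response" | tail -n 1) # last line
  body=$(printf '%s\n' "$response" | sed '$d')       # everything before it

  # Assumption: any status other than 200 is a failure.
  if [ "$http_code" = "200" ]; then
    printf '%s\n' "$body"
  else
    printf 'HTTP %s: %s\n' "$http_code" "$body" >&2
    return 1
  fi
}
```

Call it as `get_invite "$INVITE_ID"`. Error bodies go to stderr, so a downstream JSON parser reading stdout only sees successful responses.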

### Response (200)

```json
{
  "id": "invite_015gWxCN9Hfg2QhZwTK7Mdeu",
  "accepted_at": "2019-12-27T18:11:19.117Z",
  "created_by": {
    "type": "user_actor",
    "user_id": "user_01WxYzAbCdEfGhJkMnPqRsTu"
  },
  "email": "user@example.com",
  "expires_at": "2024-11-20T23:58:27.427722Z",
  "invited_at": "2024-10-30T23:58:27.427722Z",
  "rbac_group_ids": [
    "string"
  ],
  "role": "admin",
  "status": "pending",
  "type": "invite"
}
```
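
A stored copy of this response can go stale: it may still say `"pending"` after `expires_at` has passed. The following is a minimal sketch that checks both fields. The `to_digits` and `invite_is_open` helpers are hypothetical, and the comparison assumes timestamps are in UTC with a `Z` suffix, as in the sample response.

```bash
# Hypothetical helper: reduce YYYY-MM-DDTHH:MM:SS... to a 14-digit integer,
# dropping fractional seconds. Assumption: the timestamp is in UTC.
to_digits() {
  printf '%s' "$1" | cut -c1-19 | tr -cd '0-9'
}

# Hypothetical helper: succeed if the Invite is pending and not yet expired.
# Arguments: status, expires_at, and an optional current time (defaults to now).
invite_is_open() {
  local invite_status="$1"
  local expires_at="$2"
  local now="${3:-$(date -u +%Y-%m-%dT%H:%M:%SZ)}"

  [ "$invite_status" = "pending" ] &&
    [ "$(to_digits "$now")" -lt "$(to_digits "$expires_at")" ]
}

# Values from the sample response, checked at an illustrative time.
if invite_is_open pending 2024-11-20T23:58:27.427722Z 2024-11-01T00:00:00Z; then
  echo "open" # this branch runs
else
  echo "closed"
fi
```

The check has one-second resolution. For an authoritative answer, retrieve the Invite again and read its current `status`.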