---
title: Get IP Allowlist
url: https://platform.claude.com/docs/en/api/beta/organization/ip_allowlist/retrieve
---

# Get IP Allowlist

**GET** `/v1/organizations/ip_allowlist`

Retrieve the organization's IP allowlist and whether it is enforced.

**Accepted credentials:**

- In a Claude Enterprise organization: an organization-level Admin API key with the `read:ip_allowlist`, `write:ip_allowlist`, or `read:org_audit` scope.

- In a Claude Console organization: an Admin API key, an OAuth access token with the `org:admin` scope, or a personal key or service account key that isn't scoped to a workspace and whose linked account has the admin role.

While the list is enforced and contains at least one range, a request from an address outside every listed range returns `403`.
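
For a caller whose address is known, an `ip_not_in_allowed_range` `403` therefore needs three conditions at once: enforcement is on, the list is not empty, and no range contains the caller's address. The following minimal sketch models that rule locally, assuming an IPv4 caller. The helpers `ip_to_int`, `in_cidr`, and `predict_access` are hypothetical and do not describe how the server performs the check.

```bash
# Hypothetical helper: convert a dotted-quad IPv4 address to an integer.
ip_to_int() {
  local a b c d
  IFS=. read -r a b c d <<< "$1"
  echo $(( (a << 24) | (b << 16) | (c << 8) | d ))
}

# Hypothetical helper: succeed if IPv4 address $1 lies in CIDR range $2.
in_cidr() {
  local ip=$1 net=${2%/*} bits=${2#*/}
  # Keep the top $bits bits of a 32-bit value.
  local mask=$(( (0xFFFFFFFF << (32 - bits)) & 0xFFFFFFFF ))
  (( ($(ip_to_int "$ip") & mask) == ($(ip_to_int "$net") & mask) ))
}

# Hypothetical helper. Usage: predict_access <enforcement type> <ipv4> [range...]
predict_access() {
  local enforcement=$1 ip=$2 range
  shift 2
  # A list that is not enforced, or has no ranges, blocks nothing.
  if [[ $enforcement != enabled || $# -eq 0 ]]; then
    echo allowed
    return
  fi
  for range in "$@"; do
    # Assumption: the caller is IPv4, so IPv6 ranges are skipped.
    [[ $range == *:* ]] && continue
    if in_cidr "$ip" "$range"; then
      echo allowed
      return
    fi
  done
  echo 403
}

predict_access enabled 192.0.2.10 192.0.2.0/24 2001:db8::/48    # allowed
predict_access enabled 198.51.100.7 192.0.2.0/24 2001:db8::/48  # 403
predict_access enabled 198.51.100.7                             # allowed (empty list)
```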

Every request must include the beta header `anthropic-beta: admin-ip-allowlist-2026-10-22`. A request without it, or from an organization not enabled for this beta, returns `404`. The IP Allowlist API is in beta and is available to Claude Enterprise and Claude Console organizations. It is not available to organizations managed through a cloud provider.
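
Because a missing header and an organization outside the beta both produce `404`, it can help to send the header from one place and branch on the status code. A minimal sketch, assuming `ANTHROPIC_API_KEY` holds an accepted credential; the function name `get_ip_allowlist` and its messages are hypothetical.

```bash
# Hypothetical wrapper: print the response body on 200, otherwise report and fail.
get_ip_allowlist() {
  local response http_status body
  # -w appends a newline and the status code after the body.
  response=$(curl -sS -w '\n%{http_code}' \
    https://api.anthropic.com/v1/organizations/ip_allowlist \
    -H 'anthropic-version: 2026-10-21' \
    -H 'anthropic-beta: admin-ip-allowlist-2026-10-22' \
    -H "Authorization: Bearer $ANTHROPIC_API_KEY") || return 1

  http_status=${response##*$'\n'}  # text after the last newline
  body=${response%$'\n'*}          # text before the last newline

  case $http_status in
    200)
      printf '%s\n' "$body"
      ;;
    404)
      # The beta header was sent, so beta access is the likely cause.
      echo "404: the organization may not be enabled for this beta" >&2
      return 1
      ;;
    *)
      echo "$http_status: $body" >&2
      return 1
      ;;
  esac
}
```

With this shape, `allowlist=$(get_ip_allowlist)` captures only a successful body, and failures go to standard error.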

## Headers

- `"anthropic-version": optional string`

  The version of the Claude API you want to use.

  Read more about [versioning and our version history](https://platform.claude.com/docs/en/api/versioning?sdk=http).

- `"anthropic-beta": array of AnthropicBeta`

  This endpoint is in beta: requests must send `admin-ip-allowlist-2026-10-22` in this header.

  - `string`

  - `"computer-use-2024-10-22"`

  - `"computer-use-2025-01-24"`

  - `"output-128k-2025-02-19"`

  - `"mcp-client-2025-04-04"`

  - `"mcp-client-2025-11-20"`

  - `"dev-full-thinking-2025-05-14"`

  - `"interleaved-thinking-2025-05-14"`

  - `"code-execution-2025-05-22"`

  - `"context-1m-2025-08-07"`

  - `"context-management-2025-06-27"`

  - `"model-context-window-exceeded-2025-08-26"`

  - `"fast-mode-2026-02-01"`

  - `"output-300k-2026-03-24"`

  - `"user-profiles-2026-03-24"`

  - `"user-profiles-2026-08-18"`

  - `"user-profiles-2026-09-04"`

  - `"advisor-tool-2026-03-01"`

  - `"managed-agents-2026-04-01"`

  - `"dreaming-2026-04-21"`

  - `"thinking-token-count-2026-05-13"`

  - `"server-side-fallback-2026-06-01"`

  - `"server-side-fallback-2026-07-01"`

  - `"fallback-credit-2026-06-01"`

  - `"fallback-credit-2026-07-01"`

  - `"agent-memory-2026-07-22"`

  - `"mid-conversation-tool-changes-2026-07-01"`

  - `"compact-2026-01-12"`

  - `"computer-use-2025-11-24"`

  - `"mcp-tunnels-2026-06-22"`

  - `"structured-outputs-2025-11-13"`

  - `"task-budgets-2026-03-13"`

  - `"thinking-display-updates-2026-08-18"`

  - `"mid-conversation-output-config-2026-07-01"`

  - `"thinking-binding-controls-2026-08-01"`

  - `"mid-conversation-system-clear-at-2026-08-21"`

  - `"compact-2026-09-04"`

  - `"inline-tools-2026-09-15"`

  - `"mcp-client-2026-09-15"`

  - `"ce-plugins-2026-09-01"`

  - `"spend-limit-reads-2026-09-26"`

  - `"telemetry-destinations-2026-08-11"`

  - `"webhooks-2026-10-07"`

  - `"admin-user-sign-out-2026-10-08"`

  - `"message-threads-2026-08-12"`

  - `"analytics-usage-cost-2026-08-24"`

  - `"experimental-claude-tag-2026-10-21"`

  - `"admin-ip-allowlist-2026-10-22"`

  - `"ce-claude-code-managed-settings-2026-10-06"`

  - `"ce-connectors-2026-09-16"`

  - `"ce-project-tags-2026-10-09"`

  - `"efs-2026-10-01"`

  - `"google-managed-data-controls-2026-09-01"`

  - `"mcp-client-2026-11-21"`

  - `"platform-efs-attestation-2026-11-05"`

  - `"resumption-2026-10-08"`

  - `"thinking-display-titles-2026-12-01"`

  - `"user-profiles-billing-2026-10-01"`

## Returns

- `BetaIPAllowlist object`

  The organization's IP allowlist.

  - `type: "ip_allowlist"`

    default: ip_allowlist

  - `enforcement: BetaIPAllowlistEnforcement`

    Whether the list is enforced. Read-only: turn enforcement on or off in the organization's settings.

    - `BetaIPAllowlistEnforcementEnabled object`

      The organization's allowlist is enforced.

      - `type: "enabled"`

        default: enabled

      - `admin_access: BetaIPAllowlistAdminAccess`

        Whether people who manage the list may open its settings page (where that page is available) from an address outside the list. This does not exempt API keys from enforcement.

        - `BetaIPAllowlistAdminAccessAnyAddress object`

          People who manage the list may open its settings page from any address.

          - `type: "any_address"`

            default: any_address

        - `BetaIPAllowlistAdminAccessListedAddressesOnly object`

          People who manage the list must open its settings page from a listed address.

          - `type: "listed_addresses_only"`

            default: listed_addresses_only

    - `BetaIPAllowlistEnforcementDisabled object`

      The organization's allowlist is not enforced.

      - `type: "disabled"`

        default: disabled

  - `ip_ranges: array of string`

    The allowed ranges in CIDR notation, sorted as text rather than by numeric address.

  - `ip_ranges_version: string`

    An opaque version identifier for `ip_ranges`. Send it when you replace the list so that the replacement cannot overwrite a change made since this read.
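
Since `ip_ranges` is an array of strings, one way to preview a replacement is to compare it as text against the list you intend to send. A minimal sketch, assuming each list has one range per line; the helper names and the `desired` values are hypothetical.

```bash
# Hypothetical helper: drop blank lines, then sort bytewise and remove duplicates.
# Sorting locally avoids depending on the exact text order the API uses.
normalize() {
  printf '%s\n' "$1" | sed '/^$/d' | LC_ALL=C sort -u
}

# Hypothetical helpers. Usage: <function> "$current" "$desired"
ranges_to_add() {
  # -13 keeps lines found only in the second input.
  LC_ALL=C comm -13 <(normalize "$1") <(normalize "$2")
}
ranges_to_remove() {
  # -23 keeps lines found only in the first input.
  LC_ALL=C comm -23 <(normalize "$1") <(normalize "$2")
}

current=$'192.0.2.0/24\n2001:db8::/48'
desired=$'203.0.113.0/24\n192.0.2.0/24'  # hypothetical target list

ranges_to_add "$current" "$desired"     # 203.0.113.0/24
ranges_to_remove "$current" "$desired"  # 2001:db8::/48
```

The comparison is purely textual, so two spellings of the same IPv6 range show up as a difference.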

## Errors

Any method can also return the general [HTTP errors](https://platform.claude.com/docs/en/api/errors?sdk=http).

Each code below is the value of `error.details.error_code` in the response body.

- `organization_type_not_supported` (HTTP status 400)

  The endpoint does not support the organization's type. Each endpoint's description says which organization types it supports.

- `ip_not_in_allowed_range` (HTTP status 403)

  The organization's IP allowlist is enforced, and the request came from an address outside it or from an unknown address.

- `sandbox_egress_restricted` (HTTP status 403)

  The request came from a Claude sandbox with restricted network access. Such sandboxes are not allowed to make this request. Send it from outside the sandbox or from a sandbox with unrestricted network access.
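
Two of these codes share status `403`, so a client has to read `error.details.error_code` to tell them apart. A minimal sketch, assuming `error_code` appears once in the body; the function `explain_error`, its messages, and the trimmed sample body are hypothetical.

```bash
# Hypothetical helper: map an error body to a short next step.
explain_error() {
  # Assumption: "error_code" appears once, with a plain string value.
  local re='"error_code"[[:space:]]*:[[:space:]]*"([^"]+)"' code=
  if [[ $1 =~ $re ]]; then
    code=${BASH_REMATCH[1]}
  fi
  case $code in
    organization_type_not_supported)
      echo "check the organization type" ;;
    ip_not_in_allowed_range)
      echo "retry from a listed address" ;;
    sandbox_egress_restricted)
      echo "retry from outside the restricted sandbox" ;;
    *)
      # No code, or one this sketch does not know.
      echo "handle as a general HTTP error" ;;
  esac
}

# Hypothetical body, trimmed to the documented error.details.error_code path.
explain_error '{"error":{"details":{"error_code":"ip_not_in_allowed_range"}}}'
# retry from a listed address
```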

## Example

```bash
curl https://api.anthropic.com/v1/organizations/ip_allowlist \
    -H 'anthropic-version: 2026-10-21' \
    -H 'anthropic-beta: admin-ip-allowlist-2026-10-22' \
    -H "Authorization: Bearer $ANTHROPIC_API_KEY"
```

### Response (200)

```json
{
  "enforcement": {
    "admin_access": {
      "type": "any_address"
    },
    "type": "enabled"
  },
  "ip_ranges": [
    "192.0.2.0/24",
    "2001:db8::/48"
  ],
  "ip_ranges_version": "308c1d686d21b8f5ba8ad995ce27a5c68ffb2278b0979e6446406b4fdb02a5ae",
  "type": "ip_allowlist"
}
```
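
`enforcement` is a tagged union: `admin_access` is present only when its `type` is `enabled`. The following minimal sketch reads both variants and the version from a response body. It assumes the documented `type` values do not repeat elsewhere in the body; the helpers `match` and `summarize_allowlist` are hypothetical.

```bash
# Hypothetical helper: print the value of key $2 in body $1 if it matches pattern $3.
match() {
  local re="\"$2\"[[:space:]]*:[[:space:]]*\"($3)\""
  if [[ $1 =~ $re ]]; then
    echo "${BASH_REMATCH[1]}"
  fi
}

# Hypothetical helper: print enforcement, admin access, and version on one line.
summarize_allowlist() {
  local enforcement admin_access=n/a version
  # Assumption: these type values identify their objects unambiguously.
  enforcement=$(match "$1" type 'enabled|disabled')
  if [[ $enforcement == enabled ]]; then
    admin_access=$(match "$1" type 'any_address|listed_addresses_only')
  fi
  # The version is opaque, so it is copied without interpretation.
  version=$(match "$1" ip_ranges_version '[^"]+')
  echo "enforcement=$enforcement admin_access=$admin_access version=$version"
}

# Hypothetical body for the disabled variant, with a placeholder version.
summarize_allowlist '{
  "enforcement": {"type": "disabled"},
  "ip_ranges": [],
  "ip_ranges_version": "example-version",
  "type": "ip_allowlist"
}'
# enforcement=disabled admin_access=n/a version=example-version
```

Pattern matching keeps the sketch free of dependencies; a JSON parser such as `jq` is the sturdier choice for production scripts.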