---
title: Get Messages Usage Report
url: https://platform.claude.com/docs/en/api/beta/organization/usage_report/retrieve_messages
---

# Get Messages Usage Report

**GET** `/v1/organizations/usage_report/messages`

[Legacy] Get a report of your organization's Messages API usage, aggregated into time buckets.

This endpoint is part of the legacy Usage and Cost API. For new integrations, use [`GET /v1/organizations/analytics/usage`](https://platform.claude.com/docs/en/api/beta/organization/analytics/usage/list?sdk=http) in the Usage and Cost Analytics API instead. To move an existing integration, see [Migrate from the Usage and Cost API](https://platform.claude.com/docs/en/manage-claude/usage-cost-analytics-api?sdk=http#migrate-from-usage-cost-api).

## Query parameters

- `starting_at: string`

  Return time buckets that start on or after this RFC 3339 timestamp.
  Each time bucket is snapped to the start of the minute, hour, or day in UTC, depending on `bucket_width`.

  format: date-time

- `"account_ids[]": optional array of string`

  Restrict usage returned to the specified user account ID(s).

- `"api_key_ids[]": optional array of string`

  Restrict usage returned to the specified API key ID(s).

- `bucket_width: optional "1d" or "1h" or "1m"`

  Time granularity of the response data.

  default: 1d

  - `"1d"`

  - `"1h"`

  - `"1m"`

- `"context_window[]": optional array of BetaAnalyticsContextWindow`

  Restrict usage returned to the specified context window(s). See the `context_window` response field for how a request is classified.

  - `"0-200k"`

  - `"200k-1M"`

- `ending_at: optional string`

  Return time buckets that end before this RFC 3339 timestamp.

  format: date-time

- `"group_by[]": optional array of "account_id" or "api_key_id" or "context_window" or 6 more`

  Group results by any subset of the following dimensions.

  - `"account_id"`

  - `"api_key_id"`

  - `"context_window"`

  - `"inference_geo"`

  - `"model"`

  - `"service_account_id"`

  - `"service_tier"`

  - `"speed"`

  - `"workspace_id"`

- `"inference_geos[]": optional array of BetaAnalyticsInferenceGeoFilter`

  Restrict usage returned to the specified inference geo(s). Use `not_available` for models that do not support specifying `inference_geo`.

  - `"global"`

  - `"not_available"`

  - `"us"`

- `limit: optional number`

  Maximum number of time buckets to return in the response.

  The default and maximum limits depend on `bucket_width`:

  - `"1d"`: Default of 7 days, maximum of 31 days

  - `"1h"`: Default of 24 hours, maximum of 168 hours

  - `"1m"`: Default of 60 minutes, maximum of 1440 minutes

- `"models[]": optional array of string`

  Restrict usage returned to the specified model(s).

- `page: optional string`

  Set to the `next_page` token from the previous response to fetch the next page.

- `"service_account_ids[]": optional array of string`

  Restrict usage returned to the specified service account ID(s).

- `"service_tiers[]": optional array of BetaAnalyticsServiceTier`

  Restrict usage returned to the specified service tier(s).

  - `"batch"`

  - `"flex"`

  - `"flex_discount"`

  - `"priority"`

  - `"priority_on_demand"`

  - `"standard"`

- `"speeds[]": optional array of "standard" or "fast"`

  Restrict usage returned to the specified speed(s).

  - `"standard"`

  - `"fast"`

- `"workspace_ids[]": optional array of string`

  Restrict usage returned to the specified workspace ID(s).
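
As a minimal sketch of how these parameters combine, the script below builds a query for hourly usage grouped by model and workspace. It assumes that array parameters are sent by repeating the `name[]` key once per value. The helpers `max_limit` and `array_param` are hypothetical, and the date range is illustrative.

```bash
# Hypothetical helper: print the maximum `limit` documented for a bucket_width.
max_limit() {
  case "$1" in
    1d) echo 31 ;;
    1h) echo 168 ;;
    1m) echo 1440 ;;
    *) echo "unknown bucket_width: $1" >&2; return 1 ;;
  esac
}

# Hypothetical helper: print `name[]=value` pairs joined with `&`.
# Assumption: array parameters repeat the key once per value.
# Values are not URL-encoded here.
array_param() {
  name=$1
  shift
  sep=''
  for value in "$@"; do
    printf '%s%s[]=%s' "$sep" "$name" "$value"
    sep='&'
  done
}

bucket_width=1h
query='starting_at=2025-08-01T00:00:00Z&ending_at=2025-08-08T00:00:00Z'
query="$query&bucket_width=$bucket_width&limit=$(max_limit "$bucket_width")"
query="$query&$(array_param group_by model workspace_id)"
echo "$query"
```

The result can be passed to `curl -G` as `-d "$query"`. Values that contain reserved characters, such as a timestamp with a `+` offset, are safer to send with `--data-urlencode`.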

## Headers

- `"anthropic-version": optional string`

  The version of the Claude API you want to use.

  Read more about [versioning and our version history](https://platform.claude.com/docs/en/api/versioning?sdk=http).

- `"anthropic-beta": optional array of AnthropicBeta`

  Optional header to specify the beta version(s) you want to use.

  - `string`

  - `"computer-use-2024-10-22"`

  - `"computer-use-2025-01-24"`

  - `"output-128k-2025-02-19"`

  - `"mcp-client-2025-04-04"`

  - `"mcp-client-2025-11-20"`

  - `"dev-full-thinking-2025-05-14"`

  - `"interleaved-thinking-2025-05-14"`

  - `"code-execution-2025-05-22"`

  - `"context-1m-2025-08-07"`

  - `"context-management-2025-06-27"`

  - `"model-context-window-exceeded-2025-08-26"`

  - `"fast-mode-2026-02-01"`

  - `"output-300k-2026-03-24"`

  - `"user-profiles-2026-03-24"`

  - `"user-profiles-2026-08-18"`

  - `"user-profiles-2026-09-04"`

  - `"advisor-tool-2026-03-01"`

  - `"managed-agents-2026-04-01"`

  - `"dreaming-2026-04-21"`

  - `"thinking-token-count-2026-05-13"`

  - `"server-side-fallback-2026-06-01"`

  - `"server-side-fallback-2026-07-01"`

  - `"fallback-credit-2026-06-01"`

  - `"fallback-credit-2026-07-01"`

  - `"agent-memory-2026-07-22"`

  - `"mid-conversation-tool-changes-2026-07-01"`

  - `"compact-2026-01-12"`

  - `"computer-use-2025-11-24"`

  - `"mcp-tunnels-2026-06-22"`

  - `"structured-outputs-2025-11-13"`

  - `"task-budgets-2026-03-13"`

  - `"thinking-display-updates-2026-08-18"`

  - `"mid-conversation-output-config-2026-07-01"`

  - `"thinking-binding-controls-2026-08-01"`

  - `"mid-conversation-system-clear-at-2026-08-21"`

  - `"compact-2026-09-04"`

  - `"inline-tools-2026-09-15"`

  - `"mcp-client-2026-09-15"`

  - `"ce-plugins-2026-09-01"`

  - `"spend-limit-reads-2026-09-26"`

  - `"telemetry-destinations-2026-08-11"`

  - `"webhooks-2026-10-07"`

  - `"admin-user-sign-out-2026-10-08"`

  - `"message-threads-2026-08-12"`

  - `"analytics-usage-cost-2026-08-24"`

  - `"experimental-claude-tag-2026-10-21"`

  - `"admin-ip-allowlist-2026-10-22"`

  - `"ce-claude-code-managed-settings-2026-10-06"`

  - `"ce-connectors-2026-09-16"`

  - `"ce-project-tags-2026-10-09"`

  - `"efs-2026-10-01"`

  - `"google-managed-data-controls-2026-09-01"`

  - `"mcp-client-2026-11-21"`

  - `"platform-efs-attestation-2026-11-05"`

  - `"resumption-2026-10-08"`

  - `"thinking-display-titles-2026-12-01"`

  - `"user-profiles-billing-2026-10-01"`
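
Because `anthropic-beta` takes an array, a minimal sketch for building the header follows, assuming that several values are sent as one comma-separated list. The helper `beta_header` is hypothetical, and the two values are taken from the list above only for illustration; this page does not state which of them affect this endpoint.

```bash
# Hypothetical helper: print an `anthropic-beta` header line.
# Assumption: multiple values are joined with commas in a single header.
# The subshell body keeps the IFS change from leaking into the caller.
beta_header() (
  IFS=,
  printf 'anthropic-beta: %s\n' "$*"
)

header=$(beta_header fast-mode-2026-02-01 context-1m-2025-08-07)
echo "$header"
```

The result can be passed to curl as `-H "$header"`.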

## Returns

- `BetaMessagesUsageReport object`

  - `data: array of object`

    List of time buckets for this page, oldest first: one per `bucket_width` interval, including intervals with no usage (their `results` list is empty). A page holds at most `limit` buckets.

    - `ending_at: string`

      End of the time bucket (exclusive) in RFC 3339 format.

      format: date-time

    - `results: array of object`

      List of usage items for this time bucket. There may be multiple items if one or more `group_by[]` parameters are specified.

      - `account_id: string or null`

        ID of the user account that made the request. `null` if not grouping by account or if no user account made the request.

      - `api_key_id: string or null`

        ID of the API key used. `null` if not grouping by API key or if the request did not use an API key, as with usage in the Claude Console or from most Claude Managed Agents sessions.

      - `cache_creation: BetaCacheCreation`

        The number of input tokens used for cache creation, broken down by cache entry lifetime.

        - `ephemeral_1h_input_tokens: number`

          The number of input tokens used to create the 1-hour cache entry.

          default: 0, minimum: 0

        - `ephemeral_5m_input_tokens: number`

          The number of input tokens used to create the 5-minute cache entry.

          default: 0, minimum: 0

      - `cache_read_input_tokens: number`

        The number of input tokens read from the cache.

      - `context_window: BetaAnalyticsContextWindow or null`

        Context window used. `null` if not grouping by context window.

        A request is classified by comparing its prompt size with its model's own long-context boundary, the same boundary that billing uses. The two values are labels for the two classes, not literal ranges: where a model's boundary is below 200k, a request whose prompt exceeds that boundary is reported under `200k-1M`, and a `0-200k` filter does not return it. Where the report cannot determine a model's boundary, it uses 200k instead. Usage stored before this classification took effect may still be reported under its earlier value, at any `bucket_width`, until it expires. Billed amounts are not affected.

        - `"0-200k"`

        - `"200k-1M"`

      - `inference_geo: BetaAnalyticsInferenceGeoFilter or null`

        Inference geo used: the request's `inference_geo` parameter if set, otherwise the workspace's `default_inference_geo`.
        For models that do not support specifying `inference_geo`, the value is `"not_available"`. Always `null` if not grouping by inference geo.

        - `"global"`

        - `"not_available"`

        - `"us"`

      - `model: string or null`

        Model used. `null` if not grouping by model.

      - `output_tokens: number`

        The number of output tokens generated.

      - `server_tool_use: BetaAnalyticsServerToolUse`

        Server-side tool usage metrics.

        - `web_search_requests: number`

          The number of web search requests made.

      - `service_account_id: string or null`

        ID of the service account that made the request. `null` if not grouping by service account or if no service account made the request. This can be the ID of an Anthropic-managed service account, such as one that runs Claude Managed Agents sessions, which the Service Accounts endpoints do not return.

      - `service_tier: BetaAnalyticsServiceTier or null`

        Service tier used. `null` if not grouping by service tier.

        - `"batch"`

        - `"flex"`

        - `"flex_discount"`

        - `"priority"`

        - `"priority_on_demand"`

        - `"standard"`

      - `speed: "standard" or "fast" or null`

        Speed of the usage. `null` if not grouping by speed.

        - `"standard"`

        - `"fast"`

      - `uncached_input_tokens: number`

        The number of uncached input tokens processed.

      - `workspace_id: string or null`

        ID of the workspace used. `null` if not grouping by workspace or if the usage belongs to the default workspace.

    - `starting_at: string`

      Start of the time bucket (inclusive) in RFC 3339 format.

      format: date-time

  - `has_more: boolean`

    Indicates whether more results are available beyond this page.

  - `next_page: string or null`

    Opaque cursor for the next page, or `null` when `has_more` is false. Pass it as the `page` parameter in the next request.
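
The `context_window` classification rule described above can be sketched as follows. This illustrates the stated rule and is not the service's implementation. It assumes that sizes are measured in tokens and that 200k means 200,000. The function name and the 128,000 boundary are hypothetical.

```bash
# Hypothetical helper: classify_context_window PROMPT_SIZE [MODEL_BOUNDARY]
# Assumption: sizes are token counts, and 200k means 200000.
classify_context_window() {
  prompt_size=$1
  # Fall back to 200k when the model's boundary is unknown.
  boundary=${2:-200000}
  if [ "$prompt_size" -gt "$boundary" ]; then
    echo '200k-1M'
  else
    echo '0-200k'
  fi
}

# Hypothetical model with a boundary below 200k.
classify_context_window 150000 128000   # prints 200k-1M
# Same prompt size, boundary unknown.
classify_context_window 150000          # prints 0-200k
```

The first call shows why the values are labels rather than ranges: a 150,000-token prompt can be reported under `200k-1M`.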

## Example

```bash
curl -G https://api.anthropic.com/v1/organizations/usage_report/messages \
    -H 'anthropic-version: 2026-10-21' \
    -H "Authorization: Bearer $ANTHROPIC_API_KEY" \
    -d 'starting_at=2024-10-30T23:58:27.427722Z'
```

### Response (200)

```json
{
  "data": [
    {
      "ending_at": "2025-08-02T00:00:00Z",
      "results": [
        {
          "account_id": "user_01WxYzAbCdEfGhJkMnPqRsTu",
          "api_key_id": "apikey_01BcDeFgHjKmNpQrStUvWxYz",
          "cache_creation": {
            "ephemeral_1h_input_tokens": 0,
            "ephemeral_5m_input_tokens": 0
          },
          "cache_read_input_tokens": 200,
          "context_window": "0-200k",
          "inference_geo": "global",
          "model": "claude-opus-5-5",
          "output_tokens": 500,
          "server_tool_use": {
            "web_search_requests": 10
          },
          "service_account_id": "svac_01Hk3R9TWxq7CfQak00OiVw4",
          "service_tier": "standard",
          "speed": "standard",
          "uncached_input_tokens": 1500,
          "workspace_id": "wrkspc_01AbCdEfGhJkLmNpQrStUvWx"
        }
      ],
      "starting_at": "2025-08-01T00:00:00Z"
    }
  ],
  "has_more": true,
  "next_page": "page_MjAyNS0wNS0xNFQwMDowMDowMFo="
}
```
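
This response has `has_more: true`, so more buckets remain. The following is a minimal sketch that follows `next_page` until it is `null` and then totals input tokens across all pages. It assumes that the original query parameters are repeated alongside `page`, and that the uncached, cache read, and cache creation counts do not overlap. The three function names are hypothetical.

```bash
# Hypothetical helper: fetch one page; extra arguments are passed to curl.
fetch_usage_page() {
  starting_at=$1
  shift
  curl -sS --fail -G https://api.anthropic.com/v1/organizations/usage_report/messages \
      -H 'anthropic-version: 2026-10-21' \
      -H "Authorization: Bearer $ANTHROPIC_API_KEY" \
      --data-urlencode "starting_at=$starting_at" "$@"
}

# Hypothetical helper: print every page's JSON body in order.
# Assumption: `starting_at` is sent again together with `page`.
fetch_all_pages() {
  cursor=''
  while :; do
    if [ -n "$cursor" ]; then
      body=$(fetch_usage_page "$1" --data-urlencode "page=$cursor") || return 1
    else
      body=$(fetch_usage_page "$1") || return 1
    fi
    printf '%s\n' "$body"
    # The pattern matches only a quoted value, so `null` yields an empty cursor.
    cursor=$(printf '%s\n' "$body" | sed -n 's/.*"next_page": *"\([^"]*\)".*/\1/p')
    [ -n "$cursor" ] || break
  done
}

# Hypothetical helper: sum input token fields from JSON on stdin.
# Assumption: these four counts are disjoint, so they can be added.
total_input_tokens() {
  tr ',{}' '\n\n\n' | awk -F: '
    /"(uncached|cache_read|ephemeral_1h|ephemeral_5m)_input_tokens"/ { sum += $2 }
    END { print sum + 0 }'
}
```

To run it, use `fetch_all_pages 2025-08-01T00:00:00Z | total_input_tokens`. For the single page above, the total would be 1500 + 200 + 0 + 0 = 1700. The cursor is sent with `--data-urlencode` because it can contain reserved characters, such as the trailing `=` in the example. The `sed` and `awk` parsing keeps the sketch free of extra dependencies; a real JSON parser such as `jq` is the more robust choice.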

## Example (Google Cloud, Anthropic managed)

```bash
curl -G "https://claude.googleapis.com/v1/projects/$ANTHROPIC_GOOGLE_CLOUD_PROJECT/locations/global/claudeOrganization/invoke/v1/organizations/usage_report/messages" \
    -H 'anthropic-version: 2026-10-21' \
    -H "Authorization: Bearer $(gcloud auth application-default print-access-token)" \
    -d 'starting_at=2024-10-30T23:58:27.427722Z'
```