---
title: Get Organization Webhook Endpoint
url: https://platform.claude.com/docs/en/api/beta/organization/webhooks/retrieve
---

# Get Organization Webhook Endpoint

**GET** `/v1/organizations/webhooks/{webhook_endpoint_id}`

Retrieve an organization webhook endpoint by ID.

Every request must include the beta header `anthropic-beta: webhooks-2026-10-07`. A request without it returns `404`, exactly as if this API did not exist. Anthropic enables organization webhook endpoints per organization; until the feature is enabled for yours, requests also return `404`. Organization webhook endpoints are in beta and are not available to organizations with HIPAA readiness enabled.
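
Because a `404` has more than one possible cause, a caller may want to handle it separately from other failures. The following is a minimal sketch. The function name `get_webhook_endpoint` is hypothetical, and `ANTHROPIC_API_KEY` is assumed to be set.

```bash
# Hypothetical helper: print the endpoint JSON on success, or an error on stderr.
# Assumes ANTHROPIC_API_KEY is set in the environment.
get_webhook_endpoint() {
  local id="$1" body http_code rc
  body=$(mktemp) || return 1

  # -o saves the response body to a file; -w prints only the HTTP status code.
  http_code=$(curl -sS -o "$body" -w '%{http_code}' \
    "https://api.anthropic.com/v1/organizations/webhooks/$id" \
    -H 'anthropic-version: 2026-10-21' \
    -H 'anthropic-beta: webhooks-2026-10-07' \
    -H "Authorization: Bearer $ANTHROPIC_API_KEY")

  case "$http_code" in
    200)
      cat "$body"
      rc=0
      ;;
    404)
      # The beta header was sent, so a missing header is ruled out.
      echo "404: feature may not be enabled for this organization" >&2
      rc=1
      ;;
    *)
      echo "unexpected HTTP status: $http_code" >&2
      rc=1
      ;;
  esac

  rm -f "$body"
  return "$rc"
}
```

Call it as `get_webhook_endpoint "$WEBHOOK_ENDPOINT_ID"`. Hardcoding the beta header in the helper removes one cause of `404` up front.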

## Path parameters

- `webhook_endpoint_id: string`

  ID of the webhook endpoint.

  maxLength: 2048
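
A client can check the length limit before sending a request. This sketch uses the hypothetical name `webhook_endpoint_url` and does no percent-encoding.

```bash
# Hypothetical helper: validate the ID and print the request URL.
webhook_endpoint_url() {
  local id="$1"
  # An empty ID would drop the last path segment of the URL.
  if [ -z "$id" ]; then
    echo "webhook_endpoint_id is empty" >&2
    return 1
  fi
  # Enforce the documented maxLength of 2048.
  if [ "${#id}" -gt 2048 ]; then
    echo "webhook_endpoint_id is longer than 2048 characters" >&2
    return 1
  fi
  printf 'https://api.anthropic.com/v1/organizations/webhooks/%s\n' "$id"
}
```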

## Headers

- `"anthropic-version": optional string`

  The version of the Claude API you want to use.

  Read more about [versioning and our version history](https://platform.claude.com/docs/en/api/versioning?sdk=http).

- `"anthropic-beta": array of AnthropicBeta`

  This endpoint is in beta: requests must send `webhooks-2026-10-07` in this header.

  - `string`

  - `"computer-use-2024-10-22"`

  - `"computer-use-2025-01-24"`

  - `"output-128k-2025-02-19"`

  - `"mcp-client-2025-04-04"`

  - `"mcp-client-2025-11-20"`

  - `"dev-full-thinking-2025-05-14"`

  - `"interleaved-thinking-2025-05-14"`

  - `"code-execution-2025-05-22"`

  - `"context-1m-2025-08-07"`

  - `"context-management-2025-06-27"`

  - `"model-context-window-exceeded-2025-08-26"`

  - `"fast-mode-2026-02-01"`

  - `"output-300k-2026-03-24"`

  - `"user-profiles-2026-03-24"`

  - `"user-profiles-2026-08-18"`

  - `"user-profiles-2026-09-04"`

  - `"advisor-tool-2026-03-01"`

  - `"managed-agents-2026-04-01"`

  - `"dreaming-2026-04-21"`

  - `"thinking-token-count-2026-05-13"`

  - `"server-side-fallback-2026-06-01"`

  - `"server-side-fallback-2026-07-01"`

  - `"fallback-credit-2026-06-01"`

  - `"fallback-credit-2026-07-01"`

  - `"agent-memory-2026-07-22"`

  - `"mid-conversation-tool-changes-2026-07-01"`

  - `"compact-2026-01-12"`

  - `"computer-use-2025-11-24"`

  - `"mcp-tunnels-2026-06-22"`

  - `"structured-outputs-2025-11-13"`

  - `"task-budgets-2026-03-13"`

  - `"thinking-display-updates-2026-08-18"`

  - `"mid-conversation-output-config-2026-07-01"`

  - `"thinking-binding-controls-2026-08-01"`

  - `"mid-conversation-system-clear-at-2026-08-21"`

  - `"compact-2026-09-04"`

  - `"inline-tools-2026-09-15"`

  - `"mcp-client-2026-09-15"`

  - `"ce-plugins-2026-09-01"`

  - `"spend-limit-reads-2026-09-26"`

  - `"telemetry-destinations-2026-08-11"`

  - `"webhooks-2026-10-07"`

  - `"admin-user-sign-out-2026-10-08"`

  - `"message-threads-2026-08-12"`

  - `"analytics-usage-cost-2026-08-24"`

  - `"experimental-claude-tag-2026-10-21"`

  - `"admin-ip-allowlist-2026-10-22"`

  - `"ce-claude-code-managed-settings-2026-10-06"`

  - `"ce-connectors-2026-09-16"`

  - `"ce-project-tags-2026-10-09"`

  - `"efs-2026-10-01"`

  - `"google-managed-data-controls-2026-09-01"`

  - `"mcp-client-2026-11-21"`

  - `"platform-efs-attestation-2026-11-05"`

  - `"resumption-2026-10-08"`

  - `"thinking-display-titles-2026-12-01"`

  - `"user-profiles-billing-2026-10-01"`
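
Since `anthropic-beta` is an array, a request can carry other beta names alongside the required one. The sketch below builds the header so that `webhooks-2026-10-07` is always present. The name `beta_header` is hypothetical, and several values are sent as one comma-separated header.

```bash
# Hypothetical helper: print an anthropic-beta header line.
# Multiple beta names are joined with commas in one header.
beta_header() {
  local required="webhooks-2026-10-07" value beta
  value="$required"
  for beta in "$@"; do
    # Skip the required beta if the caller passed it again.
    if [ "$beta" != "$required" ]; then
      value="$value,$beta"
    fi
  done
  printf 'anthropic-beta: %s\n' "$value"
}

beta_header
# anthropic-beta: webhooks-2026-10-07
```

The output can be passed to curl as `-H "$(beta_header)"`.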

## Returns

- `BetaOrganizationWebhookEndpoint object`

  A webhook endpoint that belongs to the organization rather than to one of
  its workspaces.

  - `id: string`

    ID of the webhook endpoint.

  - `created_at: string`

    When the endpoint was created, in RFC 3339 format.

    format: date-time

  - `description: string`

    Notes about the endpoint. An empty string when none were given.

  - `disabled_reason: string`

    Why Anthropic disabled the endpoint automatically. An empty string when the endpoint is enabled or when you disabled it yourself.

  - `enabled_events: array of "external_key.failed" or "external_key.recovered" or "external_storage.failed" or 4 more`

    The event types delivered to the endpoint.

    - `"external_key.failed"`

    - `"external_key.recovered"`

    - `"external_storage.failed"`

    - `"external_storage.recovered"`

    - `"user_profile.enforcement_action_opened"`

    - `"user_profile.enforcement_action_resolved"`

    - `"user_profile.program_status_updated"`

  - `name: string`

    A short label for the endpoint. An empty string when none was given.

  - `state: BetaOrganizationWebhookEndpointState`

    Whether deliveries are sent to the endpoint.

    - `"disabled"`

    - `"enabled"`

  - `updated_at: string`

    When the endpoint was last changed, in RFC 3339 format.

    format: date-time

  - `url: string`

    The HTTPS URL that deliveries are sent to.
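
Read together, `state` and `disabled_reason` distinguish three cases: enabled, disabled by you, and disabled automatically by Anthropic. A minimal sketch of that logic follows; the name `describe_endpoint_state` and its output messages are hypothetical.

```bash
# Hypothetical helper: summarize an endpoint from its state and disabled_reason.
describe_endpoint_state() {
  local state="$1" reason="$2"
  case "$state" in
    enabled)
      echo "enabled"
      ;;
    disabled)
      # A non-empty reason means Anthropic disabled the endpoint automatically.
      if [ -n "$reason" ]; then
        echo "disabled automatically: $reason"
      else
        echo "disabled manually"
      fi
      ;;
    *)
      # Any value outside the two documented states is reported as an error.
      echo "unknown state: $state" >&2
      return 1
      ;;
  esac
}

describe_endpoint_state disabled ""
# disabled manually
```

The two arguments can be read from a response body with `jq -r .state` and `jq -r .disabled_reason`.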

## Example

```bash
# Requires WEBHOOK_ENDPOINT_ID and ANTHROPIC_API_KEY to be set.
curl "https://api.anthropic.com/v1/organizations/webhooks/$WEBHOOK_ENDPOINT_ID" \
    -H 'anthropic-version: 2026-10-21' \
    -H 'anthropic-beta: webhooks-2026-10-07' \
    -H "Authorization: Bearer $ANTHROPIC_API_KEY"
```

### Response (200)

```json
{
  "id": "id",
  "created_at": "2019-12-27T18:11:19.117Z",
  "description": "description",
  "disabled_reason": "disabled_reason",
  "enabled_events": [
    "external_key.failed"
  ],
  "name": "name",
  "state": "disabled",
  "updated_at": "2019-12-27T18:11:19.117Z",
  "url": "url"
}
```
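
One way to use this response is to check whether the endpoint currently receives a given event type, which requires both `state` to be `enabled` and the event to appear in `enabled_events`. This sketch assumes `jq` is installed; the name `receives_event` is hypothetical.

```bash
# Hypothetical helper: read endpoint JSON on stdin and exit 0 only when the
# endpoint is enabled and subscribed to the event type given as $1.
# Assumes jq is installed.
receives_event() {
  # -e sets a non-zero exit status when the result is false or null.
  jq -e --arg event "$1" \
    '.state == "enabled" and any(.enabled_events[]; . == $event)' >/dev/null
}
```

Piping the sample response above into `receives_event external_key.failed` fails, because that endpoint lists the event but its `state` is `disabled`.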