---
title: Get Per-User Cost
url: https://platform.claude.com/docs/en/api/beta/organization/analytics/user_cost_report/list
---

# Get Per-User Cost

**GET** `/v1/organizations/analytics/user_cost_report`

[Legacy] Get per-user cost in USD across a date range.

Returns cost per user, ranked by spend, so you can see which users account for the most cost. Setting `group_by[]` or `bucket_width` splits a user across several rows.

Only cost attributed to a user account is included. Cost with no user account, such as Code Review usage and Claude Tag usage in Slack channels, is left out. Claude Tag one-to-one direct messages are included, with product `claude-tag`, only for members who have connected a Claude account. To see all cost by product, call `GET /v1/organizations/analytics/cost_report` with `group_by[]=product`.

Available to organizations on a Claude Enterprise plan. Requires an API key with the `read:analytics` scope.

This endpoint is one of the legacy Claude Enterprise usage and cost reports. For new integrations, use [`GET /v1/organizations/analytics/cost`](https://platform.claude.com/docs/en/api/beta/organization/analytics/cost/list?sdk=http) in the Usage and Cost Analytics API instead. To move an existing integration, see [Migrate from the Claude Enterprise usage and cost reports](https://platform.claude.com/docs/en/manage-claude/usage-cost-analytics-api?sdk=http#migrate-from-enterprise-analytics-reports).

## Query parameters

- `starting_at: string`

  Start of range, inclusive, as an RFC 3339 timestamp with a time zone offset. Must be no earlier than 2026-01-01T00:00:00Z. On the first page, it must also fall on a UTC day no more than 456 days before the current UTC day.

  format: date-time

- `bucket_width: optional "1d" or "1h" or "1m"`

  Time-bucket granularity. When set, each row's `starting_at` and `ending_at` are populated and one actor may span several rows (one per time bucket with usage). The time bucket counts toward `limit`, so one page can return multiple rows for the same actor. The `ending_at` parameter is required when `bucket_width` is set, and with `bucket_width="1m"` the range may span at most 24 hours. When `bucket_width` is omitted, each row aggregates the whole requested range, with the request's `starting_at` and `ending_at` each rounded down to the hour.

  - `"1d"`

  - `"1h"`

  - `"1m"`

- `"claude_tag_categories[]": optional array of BetaAnalyticsClaudeTagCategory`

  Filter to Claude Tag (Claude in Slack) usage in specific spend categories. Usage with no category never matches. Use `group_by[]=claude_tag_category` to break out per-category values.

  maxItems: 100

  - `"dm"`

  - `"engaged"`

  - `"monitoring"`

  - `"proactive"`

  - `"scheduled"`

- `"claude_tag_user_ids[]": optional array of string`

  Filter to Claude Tag (Claude in Slack) usage attributed to specific Slack users, by Slack user ID (for example `U0123ABCDEF`), not claude.ai user ID. Usage that is not Claude Tag, and Claude Tag usage not attributed to a single user, never matches. Use `group_by[]=claude_tag_user_id` to break out per-user values.

  maxItems: 100

- `"context_windows[]": optional array of BetaAnalyticsContextWindow`

  Filter to specific context-window pricing tiers. Use `group_by[]=context_window` to break out per-tier values.

  maxItems: 100

  - `"0-200k"`

  - `"200k-1M"`

- `ending_at: optional string`

  End of range, exclusive. When omitted, defaults to the earlier of now and `starting_at` + 31 days. The range may span at most 31 days. A `starting_at` or `ending_at` in the last second of a minute, such as 23:59:59, counts as the start of the next minute.

  format: date-time

- `exclude_deleted_users: optional boolean`

  If true, omit rows for users who are deleted (`deleted: true`). A page may contain fewer than `limit` rows; use `has_more` and `next_page` to paginate as usual.

  default: false

- `"group_by[]": optional array of "claude_tag_category" or "claude_tag_user_id" or "context_window" or 8 more`

  Break each actor's row out by the given dimensions. Accepts the same values as the bucketed `/cost_report` endpoint. The `product`, `model`, `context_window`, `inference_geo`, and `speed` dimensions count toward `limit`, as does the time bucket when `bucket_width` is set.

  `cost_type` and `token_type` do not count toward `limit`. `cost_type` returns one row per cost component (tokens, web search, code execution). `token_type` returns one row per token type, each with `cost_type: "tokens"`. Combining both returns the per-token-type rows plus the web-search and code-execution rows. A page can therefore contain more rows than `limit` when `cost_type` or `token_type` is requested.

  maxItems: 100

  - `"claude_tag_category"`

  - `"claude_tag_user_id"`

  - `"context_window"`

  - `"cost_type"`

  - `"inference_geo"`

  - `"model"`

  - `"product"`

  - `"rbac_group_id"`

  - `"slack_channel_id"`

  - `"speed"`

  - `"token_type"`

- `"inference_geos[]": optional array of BetaAnalyticsInferenceGeoFilter`

  Filter to specific inference regions. `not_available` matches rows where the region is unset. Use `group_by[]=inference_geo` to break out per-region values.

  maxItems: 100

  - `"global"`

  - `"not_available"`

  - `"us"`

- `limit: optional number`

  Number of rows per page (1-1000, default 20). Each actor occupies one row unless `group_by[]` or `bucket_width` splits the actor across rows. The extra rows produced by `cost_type` or `token_type` (cost endpoint only) do not count toward this limit, so `data` can exceed it.

  default: 20, minimum: 1, maximum: 1000

- `"models[]": optional array of string`

  Models to include. Defaults to all models. Use `group_by[]=model` to break out per-model values.

  maxItems: 100

- `order: optional "asc" or "desc"`

  Sort direction. Defaults to `desc`.

  default: desc

  - `"asc"`

  - `"desc"`

- `order_by: optional "amount" or "list_amount"`

  Metric to rank actors by. Defaults to `amount`.

  default: amount

  - `"amount"`

  - `"list_amount"`

- `page: optional string`

  Opaque cursor from a previous response's `next_page` field.

- `"products[]": optional array of BetaAnalyticsProductFilter`

  Product surfaces to include. Defaults to all products. Use `group_by[]=product` to break out per-product values.

  maxItems: 100

  - `"chat"`

  - `"chat_cowork_unified"`

  - `"claude-tag"`

  - `"claude_code"`

  - `"claude_design"`

  - `"claude_in_chrome"`

  - `"claude_meetings"`

  - `"cowork"`

  - `"office_agent"`

  - `"science"`

- `"rbac_group_ids[]": optional array of string`

  Filter to usage attributed to specific RBAC groups. Accepts tagged RBAC group IDs (`rbac_group_...`) or bare group UUIDs. A row matches when the user belonged to any of the listed groups on the (UTC) day the usage occurred; usage with no group attribution never matches.

  maxItems: 100

- `"slack_channel_ids[]": optional array of string`

  Filter to usage originating from specific Slack channels. Use `group_by[]=slack_channel_id` to break out per-channel values.

  maxItems: 100

- `"speeds[]": optional array of "fast" or "standard"`

  Filter to fast or standard inference mode. Use `group_by[]=speed` to break out per-mode values.

  maxItems: 100

  - `"fast"`

  - `"standard"`

- `"user_ids[]": optional array of string`

  Filter to specific users by tagged user ID.

  maxItems: 100
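
Because one request may span at most 31 days (24 hours with `bucket_width="1m"`), a longer period has to be covered by several requests. The following is a minimal sketch of that split, assuming GNU `date`; the helper name `split_range` is hypothetical and not part of the API.

```bash
# Hypothetical helper: print "starting_at ending_at" pairs covering [start, end).
# Usage: split_range START END [BUCKET_WIDTH]
# Assumption: GNU date, for the -d flag and the @epoch input form.
split_range() {
  local cursor end span next
  cursor=$(date -u -d "$1" +%s)
  end=$(date -u -d "$2" +%s)
  if [ "${3:-}" = "1m" ]; then
    span=86400            # 24-hour cap for 1m buckets
  else
    span=$((31 * 86400))  # 31-day cap otherwise
  fi
  while [ "$cursor" -lt "$end" ]; do
    next=$((cursor + span))
    # The last window stops at the requested end.
    if [ "$next" -gt "$end" ]; then next=$end; fi
    printf '%s %s\n' \
      "$(date -u -d "@$cursor" +%Y-%m-%dT%H:%M:%SZ)" \
      "$(date -u -d "@$next" +%Y-%m-%dT%H:%M:%SZ)"
    cursor=$next
  done
}

split_range 2026-07-01T00:00:00Z 2026-09-15T00:00:00Z 1d
# 2026-07-01T00:00:00Z 2026-08-01T00:00:00Z
# 2026-08-01T00:00:00Z 2026-09-01T00:00:00Z
# 2026-09-01T00:00:00Z 2026-09-15T00:00:00Z
```

Since `starting_at` is inclusive and `ending_at` is exclusive, each window can start exactly where the previous one ended without overlap.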
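
The interaction between `limit` and `group_by[]` can be illustrated with a small sketch. It assumes a page grouped by `model` and `token_type`, flattened to one line per row; the user IDs, model names, and the `count_page` helper are made up for illustration.

```bash
# Made-up rows: user_id, model, token_type.
rows='user_A model-x uncached_input_tokens
user_A model-x output_tokens
user_A model-y output_tokens
user_B model-x cache_read_input_tokens
user_B model-x output_tokens'

# Hypothetical helper: compare the rows returned with the entries that count
# toward limit. model counts, token_type does not, so the key is (user_id, model).
count_page() {
  awk '!seen[$1 FS $2]++ { counted++ }
       END { printf "rows=%d counted=%d\n", NR, counted }'
}

printf '%s\n' "$rows" | count_page
# rows=5 counted=3
```

Under these assumptions, a request with `limit=3` could return all five rows on one page, so `has_more` is a safer end-of-results signal than comparing the length of `data` with `limit`.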

## Headers

- `"anthropic-version": optional string`

  The version of the Claude API you want to use.

  Read more about [versioning and the version history](https://platform.claude.com/docs/en/api/versioning?sdk=http).

## Returns

- `data: array of BetaAnalyticsCostUsersItem`

  Rows for this page, ranked by `order_by` in the `order` direction. One row per user, or several per user when `group_by[]` or `bucket_width` breaks that user's usage or cost out across rows. Rows split out by `cost_type` or `token_type` (cost endpoint only) stay adjacent and are ranked as one unit.

  - `actor: BetaAnalyticsUserActor`

    The user this row's usage or cost is attributed to. Always a `user_actor`.

    - `BetaAnalyticsUserActor object`

      - `type: "user_actor"`

        Actor type. Always `"user_actor"`.

      - `deleted: boolean`

        True when the account has been deleted, or when the user is no longer a member of the organization or its associated organizations (for example, their membership was removed or they were deprovisioned via your identity provider). `email_address` and `name` follow the rules described on those fields. The `user_id` is still populated for reconciliation.

      - `email_address: string or null`

        The user's email address, including for most users who are no longer members of the organization or its associated organizations. Null when the account has been deleted and for system-minted service accounts, which have no person's mailbox behind them (check `name`). Can also be withheld (null) for a user who is no longer a member.

      - `name: string or null`

        The user's full name. Null when the user has not set a name. Returns `"Deleted User"` when the account itself has been deleted, or when the user is no longer a member of the organization or its associated organizations and the organization has chosen to hide the names of removed users. Otherwise, the name stays populated for removed users unless `email_address` is withheld, in which case the name is also null. Rows for system-minted service accounts show the service name (for example, `"Claude Security"`) or null.

      - `user_id: string`

        Tagged user ID.

  - `amount: string`

    Amount (post-discount, pre-credit) in fractional cents (minor units), as a decimal string. For example, `"41280.000000"` is 412.80 USD.

  - `claude_tag_category: BetaAnalyticsClaudeTagCategory or null`

    Claude Tag (Claude in Slack) spend category: `engaged` (a person addressed Claude in a channel or thread), `proactive` (Claude responded without being addressed), `scheduled` (a scheduled routine ran), `monitoring` (Claude watching a channel it was asked to monitor), or `dm` (direct messages with Claude). Populated only when `claude_tag_category` is in `group_by[]`; null for usage that is not Claude Tag. New categories may be added over time.

    - `"dm"`

    - `"engaged"`

    - `"monitoring"`

    - `"proactive"`

    - `"scheduled"`

  - `claude_tag_user_id: string or null`

    Slack user ID (for example `U0123ABCDEF`) of the member the Claude Tag (Claude in Slack) usage is attributed to, not a claude.ai user ID. Populated only when `claude_tag_user_id` is in `group_by[]`; null for usage that is not Claude Tag and for Claude Tag usage that is not attributed to a single user (for example `monitoring`, and `proactive` usage Claude initiated), so per-user rows can sum to less than the Claude Tag total. Cannot be combined with `group_by[]=rbac_group_id` or the `rbac_group_ids[]` filter.

  - `context_window: BetaAnalyticsContextWindow or null`

    Context-window pricing tier of the usage or cost. Null unless `context_window` is in `group_by[]`; it can also be null on grouped rows with no context-window tier, such as code execution.

    - `"0-200k"`

    - `"200k-1M"`

  - `cost_type: BetaAnalyticsCostType or null`

    Cost component the row covers; null when the row is the combined total across components.

    - `"code_execution"`

    - `"tokens"`

    - `"web_search"`

  - `currency: string`

    Currency code for the cost amount. Currently always `"USD"`.

    default: USD

  - `ending_at: string or null`

    End of the row's UTC time bucket (exclusive), as an RFC 3339 timestamp; equal to `starting_at` plus one `bucket_width`. Null unless `bucket_width` is set.

    format: date-time

  - `inference_geo: "global" or "us" or null`

    Inference region of the usage or cost. Null unless `inference_geo` is in `group_by[]`; it can also be null on grouped rows where the region is not set (the rows that `inference_geos[]=not_available` matches).

    - `"global"`

    - `"us"`

  - `list_amount: string`

    List-price amount (pre-discount) in fractional cents.

  - `model: string or null`

    Model that produced the usage or cost, as a model name in the form the `models[]` filter accepts (for example, `claude-opus-5-5`). Null unless `model` is in `group_by[]`; it can also be null on grouped rows whose usage or cost is not attributed to a specific model, such as code execution or some flat fees.

  - `product: string or null`

    Product surface that produced the usage or cost. Null unless `product` is in `group_by[]`; it can also be null on grouped rows whose usage cannot be attributed to a known surface. Values include `chat`, `claude_code`, `cowork`, `office_agent`, `claude_in_chrome`, `claude_design`, `claude-tag`, `chat_cowork_unified`, `claude_meetings`, and `science`. Some unattributed usage is reported as `"other"`.

    `claude-tag` is Claude Tag, the Claude product in Slack.

    `chat_cowork_unified` is Chat and Cowork unified, which brings Cowork's features into claude.ai chat. Chat and Cowork usage by a member who has it turned on is reported under this value instead of `chat` or `cowork`. It is accepted as a filter only where Chat and Cowork unified is available.

    `claude_meetings` is work that Claude Meetings runs for the organization rather than for a user account. Some of that work is reported under `claude_code` instead, including work from before the organization's reports began to show `claude_meetings`. Other Claude Meetings usage, such as Claude using a member's connectors in a meeting, is reported as the member's own usage and not under `claude_meetings`.

    `science` is Claude Science. Use of the Claude Science plugin in chat and Cowork can be reported under `chat`, `cowork`, or `chat_cowork_unified` instead.

    `cc_security_autopatch` is work that Claude Security runs for the organization.

  - `rbac_group_id: string or null`

    RBAC group (team) the usage is attributed to, in the public tagged `rbac_group_...` form. The activity resources use the same form for this key, so a team has one ID across resources, and that ID round-trips as an `rbac_group_ids[]` filter value. Populated only when `rbac_group_id` is in `group_by[]`. Attribution uses any-membership semantics: a user in several groups contributes their full usage to each of those groups' rows, so the named-group rows overlap and their sum can exceed the organization total. A null value marks the single unassigned row: users in no group on that (UTC) day. For the true organization total, run the same query without `group_by[]`.

  - `requests: number or null`

    Number of API requests in this row's scope. Null when `group_by[]` includes `cost_type` or `token_type`, because the count has no per-component attribution; read it from the ungrouped response instead. For sandbox and code-execution events, this counts execution spans rather than HTTP requests (these rows surface with `product: null`).

  - `slack_channel_id: string or null`

    Slack channel the usage originated from. Populated only when `slack_channel_id` is in `group_by[]`; null for usage outside Slack, for some Claude Tag usage that has no channel recorded, and for usage recorded before channel attribution was enabled.

  - `speed: "fast" or "standard" or null`

    Inference speed mode of the usage or cost: `fast` or `standard`. Null unless `speed` is in `group_by[]`.

    - `"fast"`

    - `"standard"`

  - `starting_at: string or null`

    Start of the row's UTC time bucket (inclusive), as an RFC 3339 timestamp. Null unless `bucket_width` is set; without `bucket_width`, each row aggregates the whole requested range, with the request's `starting_at` and `ending_at` each rounded down to the hour.

    format: date-time

  - `token_type: BetaAnalyticsTokenType or null`

    Token type when `cost_type` is `tokens`; null otherwise.

    - `"cache_creation.ephemeral_1h_input_tokens"`

    - `"cache_creation.ephemeral_5m_input_tokens"`

    - `"cache_read_input_tokens"`

    - `"output_tokens"`

    - `"uncached_input_tokens"`

- `data_refreshed_at: string or null`

  RFC 3339 timestamp of the export this response was served from. Null when no export yet covers any part of the requested range, in which case `data` is empty. Data beyond this watermark is incomplete; for stable results, set `ending_at` to this value or earlier. Data is typically refreshed every 4 hours. Values can be revised as late events arrive and reconciliation runs, until about 7 days after the end of the calendar month the usage falls in; for example, values for October 1 can change until about November 7.

  format: date-time

- `has_more: boolean`

  Whether another page is available. When true, pass `next_page` as the `page` parameter to fetch it.

- `next_page: string or null`

  Opaque cursor for the next page, or null when `has_more` is false. Pass it as the `page` parameter, keeping the other parameters unchanged. A cursor can expire after the underlying data refreshes; the request then returns HTTP 410 and pagination must restart from the first page.

- `organization_id: string`

  ID of the organization.
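
The `has_more`, `next_page`, and HTTP 410 rules can be combined into one pagination loop. This is a minimal sketch that assumes `jq` is installed; the function name `fetch_all_rows` and the cap of three restarts are illustrative choices, not part of the API.

```bash
# Hypothetical helper: print every row of `data`, one JSON object per line.
# Extra arguments are passed to curl unchanged on every page.
# Assumption: jq is available for JSON parsing.
fetch_all_rows() {
  local page='' restarts=0 status body out
  body=$(mktemp)
  out=$(mktemp)
  while :; do
    status=$(curl -sS -G -o "$body" -w '%{http_code}' \
        https://api.anthropic.com/v1/organizations/analytics/user_cost_report \
        -H 'anthropic-version: 2026-10-21' \
        -H "Authorization: Bearer $ANTHROPIC_API_KEY" \
        "$@" ${page:+--data-urlencode "page=$page"})
    if [ "$status" = 410 ] && [ "$restarts" -lt 3 ]; then
      # Cursor expired: discard collected rows and restart from the first page.
      # The cap of 3 restarts is an illustrative assumption.
      restarts=$((restarts + 1))
      page=''
      : > "$out"
      continue
    fi
    if [ "$status" != 200 ]; then
      echo "request failed with HTTP $status" >&2
      rm -f "$body" "$out"
      return 1
    fi
    jq -c '.data[]' "$body" >> "$out"
    [ "$(jq -r '.has_more' "$body")" = true ] || break
    page=$(jq -r '.next_page' "$body")
  done
  cat "$out"
  rm -f "$body" "$out"
}
```

A call such as `fetch_all_rows --data-urlencode 'starting_at=2026-09-01T00:00:00Z'` keeps the other parameters unchanged across pages. Rows are buffered until the last page so that a restart does not print duplicates.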
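
The overlap described under `rbac_group_id` is easiest to see with numbers. In this sketch, the users, group IDs, amounts, and the `sum_amounts` helper are all made up; `user_A` is assumed to belong to two groups on the same day.

```bash
# Made-up rows with group_by[]=rbac_group_id: user_id, group, amount in cents.
grouped='user_A rbac_group_1 1000
user_A rbac_group_2 1000
user_B rbac_group_1 500
user_C null 250'

# The same made-up usage without group_by[]: user_id, amount in cents.
ungrouped='user_A 1000
user_B 500
user_C 250'

# Hypothetical helper: add up the last column.
sum_amounts() {
  awk '{ total += $NF } END { printf "%d\n", total }'
}

printf '%s\n' "$grouped" | sum_amounts    # 2750 (user_A counted twice)
printf '%s\n' "$ungrouped" | sum_amounts  # 1750
```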
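
The guidance under `data_refreshed_at` suggests two small calculations: capping `ending_at` at the watermark, and estimating how long a day's values can still be revised. A minimal sketch follows, assuming GNU `date` and a non-null watermark; both helper names and the sample timestamps are hypothetical.

```bash
# Assumption: GNU date, for the -d flag and relative offsets.

# Hypothetical helper: print the earlier of the desired end and the watermark.
# Usage: stable_ending_at DESIRED_END DATA_REFRESHED_AT
stable_ending_at() {
  if [ "$(date -u -d "$1" +%s)" -lt "$(date -u -d "$2" +%s)" ]; then
    echo "$1"
  else
    echo "$2"
  fi
}

# Hypothetical helper: approximate last day a YYYY-MM-DD value can be revised.
# Seven days after the month's last day is the 7th of the following month.
revisable_until() {
  date -u -d "${1%-*}-01 +1 month +6 days" +%F
}

stable_ending_at 2026-10-01T00:00:00Z 2026-09-30T20:00:00Z  # 2026-09-30T20:00:00Z
revisable_until 2026-10-01                                  # 2026-11-07
```

The second result is an estimate only, since the revision window is approximate.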

## Example

```bash
curl -G https://api.anthropic.com/v1/organizations/analytics/user_cost_report \
    -H 'anthropic-version: 2026-10-21' \
    -H "Authorization: Bearer $ANTHROPIC_API_KEY" \
    -d 'starting_at=2026-09-01T00:00:00Z'
```
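
As a sketch of a more detailed query, the function below requests daily buckets broken out by model and product. The name `daily_cost_by_model` is hypothetical, and it assumes array parameters are sent by repeating the `[]` key once per value.

```bash
# Hypothetical helper: daily per-user cost by model and product.
# Usage: daily_cost_by_model STARTING_AT ENDING_AT
# ending_at is required because bucket_width is set.
# Assumption: array parameters repeat the [] key once per value.
daily_cost_by_model() {
  curl -sS -G https://api.anthropic.com/v1/organizations/analytics/user_cost_report \
      -H 'anthropic-version: 2026-10-21' \
      -H "Authorization: Bearer $ANTHROPIC_API_KEY" \
      --data-urlencode "starting_at=$1" \
      --data-urlencode "ending_at=$2" \
      -d 'bucket_width=1d' \
      -d 'group_by[]=model' \
      -d 'group_by[]=product' \
      -d 'products[]=chat' \
      -d 'products[]=claude_code' \
      -d 'limit=1000'
}
```

For example, `daily_cost_by_model 2026-09-01T00:00:00Z 2026-09-08T00:00:00Z` covers one week. The timestamps go through `--data-urlencode` so that an offset such as `+02:00` is percent-encoded instead of being sent with a raw `+`.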

### Response (200)

```json
{
  "data": [
    {
      "actor": {
        "deleted": true,
        "email_address": "jane@example.com",
        "name": "Jane Smith",
        "type": "user_actor",
        "user_id": "user_01AbCdEfGhIjKlMnOpQrSt"
      },
      "amount": "41280.000000",
      "claude_tag_category": "dm",
      "claude_tag_user_id": "U0123ABCDEF",
      "context_window": "0-200k",
      "cost_type": "code_execution",
      "currency": "USD",
      "ending_at": "2019-12-27T18:11:19.117Z",
      "inference_geo": "global",
      "list_amount": "51600.000000",
      "model": "claude-opus-5-5",
      "product": "chat",
      "rbac_group_id": "rbac_group_012rppKaSVsmTo6NqRDXQXNF",
      "requests": 128,
      "slack_channel_id": "C0123ABCDEF",
      "speed": "fast",
      "starting_at": "2019-12-27T18:11:19.117Z",
      "token_type": "cache_creation.ephemeral_1h_input_tokens"
    }
  ],
  "data_refreshed_at": "2019-12-27T18:11:19.117Z",
  "has_more": true,
  "next_page": "next_page",
  "organization_id": "org_013FP9SaFPBg7Kw7fetjn6cF"
}
```
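
`amount` and `list_amount` are in fractional cents, so displaying them in dollars takes a conversion. This minimal sketch uses the two values from the sample response; the helper names are hypothetical.

```bash
# Hypothetical helper: convert fractional cents to USD, rounded to 2 decimals.
cents_to_usd() {
  awk -v cents="$1" 'BEGIN { printf "%.2f\n", cents / 100 }'
}

# Hypothetical helper: discount as a percentage of list price.
# Usage: discount_pct AMOUNT LIST_AMOUNT
discount_pct() {
  awk -v amount="$1" -v list="$2" 'BEGIN {
    if (list + 0 == 0) print "n/a"  # avoid dividing by zero
    else printf "%.1f\n", (list - amount) / list * 100
  }'
}

cents_to_usd 41280.000000               # 412.80
cents_to_usd 51600.000000               # 516.00
discount_pct 41280.000000 51600.000000  # 20.0
```

When totaling many rows, sum the cent values first and round once at the end. `awk` uses floating-point arithmetic, so a decimal type is likely the better fit for billing reconciliation.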