---
title: Get Per-User Token Usage
url: https://platform.claude.com/docs/en/api/beta/organization/analytics/user_usage_report/list
---

# Get Per-User Token Usage

**GET** `/v1/organizations/analytics/user_usage_report`

[Legacy] Get per-user token usage across a date range.

Returns usage per user, ranked by the chosen token metric, so you can see which users consume the most tokens. Setting `group_by[]` or `bucket_width` splits a user across several rows.

Only usage attributed to a user account is included. Usage with no user account, such as Code Review usage and Claude Tag usage in Slack channels, is left out. Claude Tag one-to-one direct messages are included, with product `claude-tag`, only for members who have connected a Claude account. To see all usage by product, call `GET /v1/organizations/analytics/usage_report` with `group_by[]=product`.

Available to organizations on a Claude Enterprise plan. Requires an API key with the `read:analytics` scope.
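
A minimal sketch of the by-product call to `/usage_report`, which also covers usage that has no user account. It assumes that endpoint accepts the same headers and the same `starting_at` parameter as this one; the function name `usage_by_product` is hypothetical.

```bash
# usage_by_product is a hypothetical helper name.
# Assumption: /usage_report accepts the same headers and starting_at as this endpoint.
# $1: start of the range, as an RFC 3339 timestamp
usage_by_product() {
  curl -sS -G https://api.anthropic.com/v1/organizations/analytics/usage_report \
      -H 'anthropic-version: 2026-10-21' \
      -H "Authorization: Bearer $ANTHROPIC_API_KEY" \
      --data-urlencode "starting_at=$1" \
      --data-urlencode 'group_by[]=product'
}
```

Call it as `usage_by_product 2026-09-01T00:00:00Z`. `--data-urlencode` percent-encodes each value, so a `+02:00` offset in a timestamp is not read as a space.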

This endpoint is one of the legacy Claude Enterprise usage and cost reports. For new integrations, use [`GET /v1/organizations/analytics/usage`](https://platform.claude.com/docs/en/api/beta/organization/analytics/usage/list?sdk=http) in the Usage and Cost Analytics API instead. To move an existing integration, see [Migrate from the Claude Enterprise usage and cost reports](https://platform.claude.com/docs/en/manage-claude/usage-cost-analytics-api?sdk=http#migrate-from-enterprise-analytics-reports).

## Query parameters

- `starting_at: string`

  Start of range, inclusive, as an RFC 3339 timestamp that includes a time zone. Must be no earlier than 2026-01-01T00:00:00Z and, on the first page, must fall on a UTC day no more than 456 days before the current UTC day.

  format: date-time

- `bucket_width: optional "1d" or "1h" or "1m"`

  Time-bucket granularity. When set, each row's `starting_at` and `ending_at` fields are populated, and one actor may span several rows (one per time bucket with usage). Each of those rows counts toward `limit`, so one page can return multiple rows for the same actor. The `ending_at` query parameter is required when `bucket_width` is set, and with `bucket_width="1m"` the range may span at most 24 hours. When `bucket_width` is omitted, each row aggregates the requested range, with the requested `starting_at` and `ending_at` each rounded down to the hour.

  - `"1d"`

  - `"1h"`

  - `"1m"`

- `"claude_tag_categories[]": optional array of BetaAnalyticsClaudeTagCategory`

  Filter to Claude Tag (Claude in Slack) usage in specific spend categories. Usage with no category never matches. Use `group_by[]=claude_tag_category` to break out per-category values.

  maxItems: 100

  - `"dm"`

  - `"engaged"`

  - `"monitoring"`

  - `"proactive"`

  - `"scheduled"`

- `"claude_tag_user_ids[]": optional array of string`

  Filter to Claude Tag (Claude in Slack) usage attributed to specific Slack users, by Slack user ID (for example `U0123ABCDEF`), not claude.ai user ID. Usage that is not Claude Tag, and Claude Tag usage not attributed to a single user, never matches. Use `group_by[]=claude_tag_user_id` to break out per-user values.

  maxItems: 100

- `"context_windows[]": optional array of BetaAnalyticsContextWindow`

  Filter to specific context-window pricing tiers. Use `group_by[]=context_window` to break out per-tier values.

  maxItems: 100

  - `"0-200k"`

  - `"200k-1M"`

- `ending_at: optional string`

  End of range, exclusive. Required when `bucket_width` is set. When omitted, defaults to the earlier of now and `starting_at` + 31 days. The range may span at most 31 days. A `starting_at` or `ending_at` in the last second of a minute, such as 23:59:59, counts as the start of the next minute.

  format: date-time

- `exclude_deleted_users: optional boolean`

  If true, omit rows for deleted users (`deleted: true`). A page may contain fewer than `limit` rows; use `has_more` and `next_page` to paginate as usual.

  default: false

- `"group_by[]": optional array of "claude_tag_category" or "claude_tag_user_id" or "context_window" or 6 more`

  Break each actor's row out by the given dimensions. Accepts the same values as the bucketed `/usage_report` endpoint. `limit` bounds the number of (actor × time bucket × dimension) rows, so with dimensions or `bucket_width` present, one actor may span several rows.

  maxItems: 100

  - `"claude_tag_category"`

  - `"claude_tag_user_id"`

  - `"context_window"`

  - `"inference_geo"`

  - `"model"`

  - `"product"`

  - `"rbac_group_id"`

  - `"slack_channel_id"`

  - `"speed"`

- `"inference_geos[]": optional array of BetaAnalyticsInferenceGeoFilter`

  Filter to specific inference regions. `not_available` matches rows where the region is unset. Use `group_by[]=inference_geo` to break out per-region values.

  maxItems: 100

  - `"global"`

  - `"not_available"`

  - `"us"`

- `limit: optional number`

  Number of rows per page (1-1000, default 20). Each actor takes one row unless `group_by[]` or `bucket_width` splits the actor across rows. The exception is `cost_type`/`token_type` fan-out rows (cost endpoint only), which do not count toward this limit, so `data` can exceed it.

  default: 20, minimum: 1, maximum: 1000

- `"models[]": optional array of string`

  Models to include. Defaults to all models. Use `group_by[]=model` to break out per-model values.

  maxItems: 100

- `order: optional "asc" or "desc"`

  Sort direction. Defaults to `desc`.

  default: desc

  - `"asc"`

  - `"desc"`

- `order_by: optional "output_tokens" or "requests" or "total_tokens" or "uncached_input_tokens"`

  Metric to rank actors by. Defaults to `total_tokens`.

  default: total_tokens

  - `"output_tokens"`

  - `"requests"`

  - `"total_tokens"`

  - `"uncached_input_tokens"`

- `page: optional string`

  Opaque cursor from a previous response's `next_page` field.

- `"products[]": optional array of BetaAnalyticsProductFilter`

  Product surfaces to include. Defaults to all products. Use `group_by[]=product` to break out per-product values.

  maxItems: 100

  - `"chat"`

  - `"chat_cowork_unified"`

  - `"claude-tag"`

  - `"claude_code"`

  - `"claude_design"`

  - `"claude_in_chrome"`

  - `"claude_meetings"`

  - `"cowork"`

  - `"office_agent"`

  - `"science"`

- `"rbac_group_ids[]": optional array of string`

  Filter to usage attributed to specific RBAC groups. Accepts tagged RBAC group IDs (`rbac_group_...`) or bare group UUIDs. A row matches when the user belonged to any of the listed groups on the (UTC) day the usage occurred; usage with no group attribution never matches.

  maxItems: 100

- `"slack_channel_ids[]": optional array of string`

  Filter to usage originating from specific Slack channels. Use `group_by[]=slack_channel_id` to break out per-channel values.

  maxItems: 100

- `"speeds[]": optional array of "fast" or "standard"`

  Filter to fast or standard inference mode. Use `group_by[]=speed` to break out per-mode values.

  maxItems: 100

  - `"fast"`

  - `"standard"`

- `"user_ids[]": optional array of string`

  Filter to specific users by tagged user ID.

  maxItems: 100
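
The range rules for `starting_at`, `ending_at`, and `bucket_width` can be checked before sending a first-page request. This sketch assumes GNU `date` (for `-d`); the function name `check_range` and its messages are hypothetical. It does not model the rule that rounds the last second of a minute up, and the server remains the authority on what it accepts.

```bash
# check_range is a hypothetical helper; it assumes GNU date.
# $1: starting_at  $2: ending_at  $3: bucket_width (optional)  $4: current time (optional)
check_range() {
  start=$(date -u -d "$1" +%s) || return 2
  end=$(date -u -d "$2" +%s) || return 2
  now=$(date -u -d "${4:-now}" +%s) || return 2
  earliest=$(date -u -d '2026-01-01T00:00:00Z' +%s)
  day=86400
  span=$((end - start))

  if [ "$start" -lt "$earliest" ]; then
    echo 'starting_at is before 2026-01-01T00:00:00Z'; return 1
  fi
  # Integer division by 86400 turns epoch seconds into UTC day numbers.
  if [ $((now / day - start / day)) -gt 456 ]; then
    echo 'starting_at is more than 456 days ago'; return 1
  fi
  if [ "$span" -gt $((31 * day)) ]; then
    echo 'range exceeds 31 days'; return 1
  fi
  if [ "${3:-}" = '1m' ] && [ "$span" -gt "$day" ]; then
    echo 'range exceeds 24 hours for 1m buckets'; return 1
  fi
  echo 'ok'
}
```

For example, `check_range 2026-09-01T00:00:00Z 2026-09-03T00:00:00Z 1m 2026-10-21T00:00:00Z` prints `range exceeds 24 hours for 1m buckets`.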

## Headers

- `"anthropic-version": optional string`

  The version of the Claude API you want to use.

  Read more about [versioning and the version history](https://platform.claude.com/docs/en/api/versioning?sdk=http).

## Returns

- `data: array of BetaAnalyticsUsageUsersItem`

  Rows for this page, ranked by `order_by` in the `order` direction. One row per user, or several per user when `group_by[]` or `bucket_width` breaks that user's usage or cost out across rows. Rows split out by `cost_type` or `token_type` (cost endpoint only) stay adjacent and are ranked as one unit.

  - `actor: BetaAnalyticsUserActor`

    The user this row's usage or cost is attributed to. Always a `user_actor`.

    - `BetaAnalyticsUserActor object`

      - `type: "user_actor"`

        Actor type. Always `"user_actor"`.

      - `deleted: boolean`

        True when the account has been deleted, or when the user is no longer a member of the organization or its associated organizations (for example, their membership was removed or they were deprovisioned via your identity provider). `email_address` and `name` follow the rules described on those fields. The `user_id` is still populated for reconciliation.

      - `email_address: string or null`

        The user's email address, including for most users who are no longer members of the organization or its associated organizations. Null when the account has been deleted and for system-minted service accounts, which have no person's mailbox behind them (check `name`). Can also be withheld (null) for a user who is no longer a member.

      - `name: string or null`

        The user's full name. Null when the user has not set a name. Returns `"Deleted User"` when the account itself has been deleted, or when the user is no longer a member of the organization or its associated organizations and the organization has chosen to hide the names of removed users. Otherwise, the name stays populated for removed users unless `email_address` is withheld, in which case the name is also null. Rows for system-minted service accounts show the service name (for example, `"Claude Security"`) or null.

      - `user_id: string`

        Tagged user ID.

  - `cache_creation: BetaCacheCreation`

    The number of input tokens for cache creation.

    - `ephemeral_1h_input_tokens: number`

      The number of input tokens used to create the 1-hour cache entry.

      default: 0, minimum: 0

    - `ephemeral_5m_input_tokens: number`

      The number of input tokens used to create the 5-minute cache entry.

      default: 0, minimum: 0

  - `cache_read_input_tokens: number`

    The number of input tokens read from the cache.

  - `claude_tag_category: BetaAnalyticsClaudeTagCategory or null`

    Claude Tag (Claude in Slack) spend category: `engaged` (a person addressed Claude in a channel or thread), `proactive` (Claude responded without being addressed), `scheduled` (a scheduled routine ran), `monitoring` (Claude watched a channel it was asked to monitor), or `dm` (direct messages with Claude). Populated only when `claude_tag_category` is in `group_by[]`; null for usage that is not Claude Tag. New categories may be added over time.

    - `"dm"`

    - `"engaged"`

    - `"monitoring"`

    - `"proactive"`

    - `"scheduled"`

  - `claude_tag_user_id: string or null`

    Slack user ID (for example `U0123ABCDEF`), not claude.ai user ID, of the member the Claude Tag (Claude in Slack) usage is attributed to. Populated only when `claude_tag_user_id` is in `group_by[]`. Null for usage that is not Claude Tag and for Claude Tag usage that is not attributed to a single user (for example, `monitoring` usage and `proactive` usage that Claude initiated), so per-user rows can sum to less than the Claude Tag total. Grouping by `claude_tag_user_id` cannot be combined with `group_by[]=rbac_group_id` or the `rbac_group_ids[]` filter.

  - `context_window: BetaAnalyticsContextWindow or null`

    Context-window pricing tier of the usage or cost. Null unless `context_window` is in `group_by[]`; it can also be null on grouped rows with no context-window tier, such as code execution.

    - `"0-200k"`

    - `"200k-1M"`

  - `ending_at: string or null`

    End of the row's UTC time bucket (exclusive), as an RFC 3339 timestamp; equal to `starting_at` plus one `bucket_width`. Null unless `bucket_width` is set.

    format: date-time

  - `inference_geo: "global" or "us" or null`

    Inference region of the usage or cost. Null unless `inference_geo` is in `group_by[]`; it can also be null on grouped rows where the region is not set (the rows that `inference_geos[]=not_available` matches).

    - `"global"`

    - `"us"`

  - `model: string or null`

    Model that produced the usage or cost, as a model name in the form the `models[]` filter accepts (for example, `claude-opus-5-5`). Null unless `model` is in `group_by[]`; it can also be null on grouped rows whose usage or cost is not attributed to a specific model, such as code execution or some flat fees.

  - `output_tokens: number`

    The number of output tokens generated.

  - `product: string or null`

    Product surface that produced the usage or cost. Null unless `product` is in `group_by[]`; it can also be null on grouped rows whose usage cannot be attributed to a known surface. Some unattributed usage is reported as `other`. Values include `chat`, `claude_code`, `cowork`, `office_agent`, `claude_in_chrome`, `claude_design`, `claude-tag`, `chat_cowork_unified`, `claude_meetings`, and `science`.

    `claude-tag` is Claude Tag, the Claude product in Slack.

    `chat_cowork_unified` is Chat and Cowork unified, which puts Cowork's features inside claude.ai chat. Chat and Cowork usage by a member who has it turned on is reported under this value instead of `chat` or `cowork`. It is accepted as a filter only where Chat and Cowork unified is available.

    `claude_meetings` is work that Claude Meetings runs for the organization rather than for a user account. Some of that work is reported under `claude_code` instead, including work from before the organization's reports began to show `claude_meetings`. Other Claude Meetings usage, such as Claude using a member's connectors in a meeting, is reported as the member's own usage and not under `claude_meetings`.

    `science` is Claude Science. Use of the Claude Science plugin in chat and Cowork can be reported under `chat`, `cowork`, or `chat_cowork_unified` instead.

    `cc_security_autopatch` is work that Claude Security runs for the organization.

  - `rbac_group_id: string or null`

    RBAC group (team) the usage is attributed to, in the public tagged `rbac_group_...` form. The activity resources use the same form for this key, so a team has one ID across resources, and the value can be passed back as an `rbac_group_ids[]` filter. Populated only when `rbac_group_id` is in `group_by[]`.

    Attribution uses any-membership semantics: a user in several groups contributes their full usage to each of those groups' rows, so the named-group rows overlap and their sum can exceed the organization total. A null value marks the single unassigned row, which covers users in no group on that (UTC) day. For the true organization total, run the same query without `group_by[]`.

  - `requests: number or null`

    Number of API requests in this row's scope. For sandbox / code-execution events, this counts execution spans rather than HTTP requests (these rows surface with `product: null`).

  - `server_tool_use: BetaAnalyticsServerToolUse`

    Server-side tool usage metrics.

    - `web_search_requests: number`

      The number of web search requests made.

  - `slack_channel_id: string or null`

    Slack channel the usage originated from. Populated only when `slack_channel_id` is in `group_by[]`; null for usage outside Slack, for some Claude Tag usage that has no channel recorded, and for usage recorded before channel attribution was enabled.

  - `speed: "fast" or "standard" or null`

    Inference speed mode of the usage or cost: `fast` or `standard`. Null unless `speed` is in `group_by[]`.

    - `"fast"`

    - `"standard"`

  - `starting_at: string or null`

    Start of the row's UTC time bucket (inclusive), as an RFC 3339 timestamp. Null unless `bucket_width` is set; without `bucket_width`, each row aggregates the requested range, with the requested `starting_at` and `ending_at` each rounded down to the hour.

    format: date-time

  - `total_tokens: number`

    Total token count across all token types. This is the value the default `order_by` (`total_tokens`) sorts on.

  - `uncached_input_tokens: number`

    The number of uncached input tokens processed.

- `data_refreshed_at: string or null`

  RFC 3339 timestamp of the export this response was served from. Null when no export yet covers any part of the requested range, in which case `data` is empty. Data beyond this watermark is incomplete; for stable results, set `ending_at` to this value or earlier.

  Data is typically refreshed every 4 hours. Values can be revised as late events arrive and reconciliation runs, until about 7 days after the end of the calendar month the usage falls in; for example, values for October 1 can change until about November 7.

  format: date-time

- `has_more: boolean`

  Whether another page is available. When true, pass `next_page` as the `page` parameter to fetch it.

- `next_page: string or null`

  Opaque cursor for the next page, or null when `has_more` is false. Pass it as the `page` parameter, keeping the other parameters unchanged. A cursor can expire after the underlying data refreshes; the request then returns HTTP 410 and pagination must restart from the first page.

- `organization_id: string`

  ID of the Organization.
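
The `has_more`, `next_page`, and HTTP 410 rules can be combined into one pagination loop. This is a sketch under a few assumptions: the function name `fetch_all_pages`, the file layout, and the cap of three restarts are hypothetical, and the `grep`/`sed` extraction assumes the cursor contains no JSON escape sequences (a JSON parser such as `jq` is more robust).

```bash
# fetch_all_pages is a hypothetical helper. It saves each page to a file
# and prints the number of pages fetched.
# $1: starting_at  $2: ending_at  $3: output directory
fetch_all_pages() {
  starting_at=$1; ending_at=$2; out_dir=$3
  mkdir -p "$out_dir"
  page=''; n=0; restarts=0

  while :; do
    n=$((n + 1))
    file="$out_dir/page-$n.json"
    # Send the cursor only after the first page; all other parameters stay unchanged.
    if [ -n "$page" ]; then set -- --data-urlencode "page=$page"; else set --; fi

    status=$(curl -sS -G https://api.anthropic.com/v1/organizations/analytics/user_usage_report \
        -H 'anthropic-version: 2026-10-21' \
        -H "Authorization: Bearer $ANTHROPIC_API_KEY" \
        --data-urlencode "starting_at=$starting_at" \
        --data-urlencode "ending_at=$ending_at" \
        "$@" -o "$file" -w '%{http_code}') || return 1

    # The cursor expired: discard saved pages and restart (assumed cap: 3 restarts).
    if [ "$status" = 410 ] && [ "$restarts" -lt 3 ]; then
      rm -f "$out_dir"/page-*.json
      page=''; n=0; restarts=$((restarts + 1))
      continue
    fi
    if [ "$status" != 200 ]; then
      echo "request failed with HTTP $status" >&2; return 1
    fi

    grep -Eq '"has_more": *true' "$file" || break
    # Assumption: the cursor has no escaped characters.
    page=$(sed -n 's/.*"next_page": *"\([^"]*\)".*/\1/p' "$file")
    [ -n "$page" ] || return 1
  done
  echo "$n"
}
```

Call it as `fetch_all_pages 2026-09-01T00:00:00Z 2026-10-01T00:00:00Z ./usage`. Discarding saved pages on a restart avoids mixing rows from before and after a data refresh.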

## Example

```bash
curl -G https://api.anthropic.com/v1/organizations/analytics/user_usage_report \
    -H 'anthropic-version: 2026-10-21' \
    -H "Authorization: Bearer $ANTHROPIC_API_KEY" \
    -d 'starting_at=2026-09-01T00:00:00Z'
```
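
A sketch of a narrower request that combines time buckets, a dimension, a filter, and a ranking metric: daily Claude Code usage per user and model, ranked by output tokens. The function name `daily_usage_by_model` is hypothetical, and the parameter values are illustrative choices.

```bash
# daily_usage_by_model is a hypothetical helper; the values below are illustrative.
# $1: starting_at  $2: ending_at (required because bucket_width is set)
daily_usage_by_model() {
  curl -sS -G https://api.anthropic.com/v1/organizations/analytics/user_usage_report \
      -H 'anthropic-version: 2026-10-21' \
      -H "Authorization: Bearer $ANTHROPIC_API_KEY" \
      --data-urlencode "starting_at=$1" \
      --data-urlencode "ending_at=$2" \
      --data-urlencode 'bucket_width=1d' \
      --data-urlencode 'group_by[]=model' \
      --data-urlencode 'products[]=claude_code' \
      --data-urlencode 'order_by=output_tokens' \
      --data-urlencode 'limit=100'
}
```

Call it as `daily_usage_by_model 2026-09-01T00:00:00Z 2026-09-08T00:00:00Z`. Because `limit` counts (actor × time bucket × dimension) rows, a user who used two models on each of those seven days would produce 14 rows that count toward the limit.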

### Response (200)

```json
{
  "data": [
    {
      "actor": {
        "deleted": true,
        "email_address": "jane@example.com",
        "name": "Jane Smith",
        "type": "user_actor",
        "user_id": "user_01AbCdEfGhIjKlMnOpQrSt"
      },
      "cache_creation": {
        "ephemeral_1h_input_tokens": 0,
        "ephemeral_5m_input_tokens": 0
      },
      "cache_read_input_tokens": 3200000,
      "claude_tag_category": "dm",
      "claude_tag_user_id": "U0123ABCDEF",
      "context_window": "0-200k",
      "ending_at": "2019-12-27T18:11:19.117Z",
      "inference_geo": "global",
      "model": "claude-opus-5-5",
      "output_tokens": 891000,
      "product": "chat",
      "rbac_group_id": "rbac_group_012rppKaSVsmTo6NqRDXQXNF",
      "requests": 128,
      "server_tool_use": {
        "web_search_requests": 10
      },
      "slack_channel_id": "C0123ABCDEF",
      "speed": "fast",
      "starting_at": "2019-12-27T18:11:19.117Z",
      "total_tokens": 5377000,
      "uncached_input_tokens": 1284500
    }
  ],
  "data_refreshed_at": "2019-12-27T18:11:19.117Z",
  "has_more": true,
  "next_page": "next_page",
  "organization_id": "org_013FP9SaFPBg7Kw7fetjn6cF"
}
```
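
One way to keep a query within the `data_refreshed_at` watermark is to read it from a saved response and cap `ending_at` at that value. This sketch assumes GNU `date` and compares at whole-second precision; the function name `stable_ending_at` is hypothetical.

```bash
# stable_ending_at is a hypothetical helper; it assumes GNU date.
# Prints the earlier of the desired ending_at and data_refreshed_at.
# $1: file containing a saved response  $2: desired ending_at
stable_ending_at() {
  # Matches only a quoted value, so a null watermark yields an empty string.
  watermark=$(sed -n 's/.*"data_refreshed_at": *"\([^"]*\)".*/\1/p' "$1")
  if [ -z "$watermark" ]; then
    echo 'no export covers this range yet' >&2; return 1
  fi
  # Compare as epoch seconds so different time zone offsets order correctly.
  if [ "$(date -u -d "$2" +%s)" -le "$(date -u -d "$watermark" +%s)" ]; then
    echo "$2"
  else
    echo "$watermark"
  fi
}
```

Call it as `stable_ending_at response.json 2026-10-01T00:00:00Z` and pass the result as `ending_at`. Capping the range excludes incomplete data, but values inside it can still be revised until about 7 days after the end of the month.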