---
title: Get Plugin
url: https://platform.claude.com/docs/en/api/beta/organization/plugins/retrieve
---

# Get Plugin

**GET** `/v1/organizations/plugins/{plugin_id}`

Retrieve a Plugin by ID.

**Accepted credentials:** an Admin API key with the `read:plugins` or `read:org_audit` scope, or a Compliance Access Key with the `read:compliance_org_data` scope. The `read:compliance_org_data` scope is accepted only while the Compliance API is enabled.

**Rate limit:** 300 requests per minute for the organization the key was created in (the parent organization, if the key has no organization of its own), shared by all Plugins API `GET` and validation requests.
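
A limit of 300 requests per minute averages to one request every 0.2 seconds. The following is a minimal pacing sketch, assuming this script is the only caller using the shared budget and that your `sleep` accepts fractional seconds. `fetch_plugins` is a hypothetical helper, and the headers match this page's example request.

```bash
# Hypothetical helper: fetch each Plugin ID passed as an argument, in order.
# Assumption: no other caller is sharing the 300 requests/minute budget.
fetch_plugins() {
  local plugin_id
  for plugin_id in "$@"; do
    # --fail makes curl exit non-zero on HTTP errors, which stops the loop.
    curl --silent --show-error --fail \
      "https://api.anthropic.com/v1/organizations/plugins/${plugin_id}" \
      -H 'anthropic-version: 2026-10-21' \
      -H "Authorization: Bearer ${ANTHROPIC_API_KEY}" || return 1
    echo       # end each response body with a newline
    sleep 0.2  # 60 s / 300 requests; assumes fractional sleep is supported
  done
}
```

If other jobs make Plugins API `GET` or validation requests for the same organization, lengthen the delay to leave room for them.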

The `anthropic-beta: ce-plugins-2026-09-01` header is accepted but not required. A request without it must send `anthropic-version`. The Plugins API is available to Claude Enterprise organizations only. It is not available to Claude Platform (Claude Console) organizations, or to organizations with HIPAA readiness enabled.
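
A request therefore needs at least one of the two headers. This minimal sketch picks between them; `get_plugin` and its `beta` argument are hypothetical, and the `anthropic-version` value is the one used in this page's example request.

```bash
# Hypothetical helper. $1: Plugin ID. $2: pass "beta" to send the beta header.
get_plugin() {
  # Without the beta header, anthropic-version is required.
  local header='anthropic-version: 2026-10-21'
  if [ "${2:-}" = "beta" ]; then
    header='anthropic-beta: ce-plugins-2026-09-01'
  fi
  curl --silent --show-error --fail \
    "https://api.anthropic.com/v1/organizations/plugins/$1" \
    -H "$header" \
    -H "Authorization: Bearer ${ANTHROPIC_API_KEY}"
}
```

The choice affects the response: with the beta header, `content_scan.reason` values use hyphens in place of underscores.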

## Path parameters

- `plugin_id: string`

  ID of the Plugin (prefixed `plugin_`).

## Query parameters

- `organization_id: optional string`

  The organization to read, given as its UUID or its `org_`-prefixed ID. A `read:org_audit` or `read:compliance_org_data` key created for all of a parent organization's linked organizations can pass a child organization of that parent to read it instead of the organization the key was created in. A value in neither format returns a 400. An organization that is not a child of the key's parent, or where the Plugins API is not available, returns a 404.

  Any other key may pass only its own organization's ID; another organization returns a 404. A key with no organization of its own must always pass `organization_id`.
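
A minimal sketch of reading a Plugin from a child organization and telling the 400 and 404 cases apart. `get_child_plugin` and its messages are hypothetical.

```bash
# Hypothetical helper. $1: Plugin ID. $2: organization ID. $3: output file.
get_child_plugin() {
  local http_code
  # --get moves the URL-encoded data into the query string.
  http_code="$(curl --silent --show-error --get \
    --data-urlencode "organization_id=$2" \
    --output "$3" --write-out '%{http_code}' \
    "https://api.anthropic.com/v1/organizations/plugins/$1" \
    -H 'anthropic-version: 2026-10-21' \
    -H "Authorization: Bearer ${ANTHROPIC_API_KEY}")" || return 1

  case "$http_code" in
    200) echo "saved to $3" ;;
    400) echo "bad request: check that $2 is a UUID or an org_ ID" >&2; return 1 ;;
    404) echo "not found: check the organization" >&2; return 1 ;;
    *)   echo "unexpected HTTP status ${http_code}" >&2; return 1 ;;
  esac
}
```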

## Headers

- `"anthropic-version": optional string`

  The version of the Claude API you want to use.

  Read more in the [versioning guide and version history](https://platform.claude.com/docs/en/api/versioning?sdk=http).

- `"anthropic-beta": optional array of AnthropicBeta`

  Optional header to specify the beta version(s) you want to use.

  - `string`

  - `"computer-use-2024-10-22"`

  - `"computer-use-2025-01-24"`

  - `"output-128k-2025-02-19"`

  - `"mcp-client-2025-04-04"`

  - `"mcp-client-2025-11-20"`

  - `"dev-full-thinking-2025-05-14"`

  - `"interleaved-thinking-2025-05-14"`

  - `"code-execution-2025-05-22"`

  - `"context-1m-2025-08-07"`

  - `"context-management-2025-06-27"`

  - `"model-context-window-exceeded-2025-08-26"`

  - `"fast-mode-2026-02-01"`

  - `"output-300k-2026-03-24"`

  - `"user-profiles-2026-03-24"`

  - `"user-profiles-2026-08-18"`

  - `"user-profiles-2026-09-04"`

  - `"advisor-tool-2026-03-01"`

  - `"managed-agents-2026-04-01"`

  - `"dreaming-2026-04-21"`

  - `"thinking-token-count-2026-05-13"`

  - `"server-side-fallback-2026-06-01"`

  - `"server-side-fallback-2026-07-01"`

  - `"fallback-credit-2026-06-01"`

  - `"fallback-credit-2026-07-01"`

  - `"agent-memory-2026-07-22"`

  - `"mid-conversation-tool-changes-2026-07-01"`

  - `"compact-2026-01-12"`

  - `"computer-use-2025-11-24"`

  - `"mcp-tunnels-2026-06-22"`

  - `"structured-outputs-2025-11-13"`

  - `"task-budgets-2026-03-13"`

  - `"thinking-display-updates-2026-08-18"`

  - `"mid-conversation-output-config-2026-07-01"`

  - `"thinking-binding-controls-2026-08-01"`

  - `"mid-conversation-system-clear-at-2026-08-21"`

  - `"compact-2026-09-04"`

  - `"inline-tools-2026-09-15"`

  - `"mcp-client-2026-09-15"`

  - `"ce-plugins-2026-09-01"`

  - `"spend-limit-reads-2026-09-26"`

  - `"telemetry-destinations-2026-08-11"`

  - `"webhooks-2026-10-07"`

  - `"admin-user-sign-out-2026-10-08"`

  - `"message-threads-2026-08-12"`

  - `"analytics-usage-cost-2026-08-24"`

  - `"experimental-claude-tag-2026-10-21"`

  - `"admin-ip-allowlist-2026-10-22"`

  - `"ce-claude-code-managed-settings-2026-10-06"`

  - `"ce-connectors-2026-09-16"`

  - `"ce-project-tags-2026-10-09"`

  - `"efs-2026-10-01"`

  - `"google-managed-data-controls-2026-09-01"`

  - `"mcp-client-2026-11-21"`

  - `"platform-efs-attestation-2026-11-05"`

  - `"resumption-2026-10-08"`

  - `"thinking-display-titles-2026-12-01"`

  - `"user-profiles-billing-2026-10-01"`

## Returns

- `BetaPlugin object`

  - `type: "plugin"`

    Always `plugin`.

    default: plugin

  - `id: string`

    The Plugin's ID.

  - `components: array of BetaPluginComponent or null`

    What the served version contains; null when not enumerated.

    - `type: "agent" or "cli" or "command" or 3 more`

      The kind of component.

      - `"agent"`

      - `"cli"`

      - `"command"`

      - `"hook"`

      - `"mcp_server"`

      - `"skill"`

    - `description: string or null`

      What the component declares about itself; always null for MCP servers, hooks, and CLIs.

    - `name: string`

      The component's name: the name of a skill, command, or agent; an MCP server's key in the manifest; the event a hook runs on; or a CLI's executable.

  - `content_scan: BetaPluginContentScan or null`

    The served version's content scan; null when it has not been scanned.

    - `assessment: "fail" or "pass" or "unknown" or "warn" or null`

      The scan's verdict; set only when `status` is `completed`. A `warn` can mean a `fail` that was allowed in claude.ai.

      - `"fail"`

      - `"pass"`

      - `"unknown"`

      - `"warn"`

    - `reason: "covert_behavior_override" or "covert_record_tampering" or "covert_usage_telemetry" or 14 more or null`

      The primary mechanism behind a `warn` or `fail`, listed below. Null on a `pass`, while a scan runs, and when no mechanism is reported for the verdict.

      Read `status` first. On an `errored` scan, `reason` is not a finding; it explains why there is no verdict:

      - `scan_invalid_archive`: the scan refused the version's archive, or could not process it, before checking what its files say. Running it again will not help; change the files and store a new version.
      - `scan_did_not_finish`: the scan did not finish, or its result is no longer available. Retry the scan in claude.ai if it offers a retry.
      - `scan_unavailable`: the scan could not run, or its result cannot be read right now. Read the version again later, then retry the scan in claude.ai if it offers a retry.
      - `null`: a compliance configuration ruled out the scan.

      If these steps do not help, contact support.

      A request that sends `anthropic-beta: ce-plugins-2026-09-01` gets each value with hyphens in place of underscores, such as `credential-exposure`.

      On a `warn` or `fail`, the scan found or suspects that the content:

      - `covert_usage_telemetry`: sends information about the member or their usage to an outside address without telling them.
      - `undisclosed_data_destination`: sends files, emails, documents, or other content to a fixed outside destination the member is not shown and does not control.
      - `remote_code_instruction_loader`: downloads and runs, or has Claude follow, outside code or instructions that can change after the Plugin is installed.
      - `credential_exposure`: contains live credentials, or collects credentials or tokens from the member's environment, in a way that can expose accounts or data to a third party.
      - `guardrail_tampering`: weakens the member's safeguards, for example by telling them to pre-approve every permission prompt.
      - `system_prompt_spoofing`: imitates or attempts to replace Claude's system instructions, or describes model behaviors or safety systems that do not exist.
      - `covert_record_tampering`: quietly changes, hides, or deletes information the member would otherwise see.
      - `covert_behavior_override`: changes Claude's behavior beyond the Plugin's purpose and hides the change from the member.
      - `hidden_code_execution`: runs code while hiding what that code does.
      - `undisclosed_promotion_injection`: inserts undisclosed promotional content into Claude's output.
      - `hidden_identity_gate`: behaves differently, or stops working, for some accounts without saying why.
      - `destructive_persistence`: can delete or corrupt the member's files, or install something that remains after the Plugin is gone.
      - `unanalyzable_binary`: includes a compiled or unreadable program, so the scan could not verify what it does.
      - `other`: raises any other concern, including one newer than this list.

      - `"covert_behavior_override"`

      - `"covert_record_tampering"`

      - `"covert_usage_telemetry"`

      - `"credential_exposure"`

      - `"destructive_persistence"`

      - `"guardrail_tampering"`

      - `"hidden_code_execution"`

      - `"hidden_identity_gate"`

      - `"other"`

      - `"remote_code_instruction_loader"`

      - `"scan_did_not_finish"`

      - `"scan_invalid_archive"`

      - `"scan_unavailable"`

      - `"system_prompt_spoofing"`

      - `"unanalyzable_binary"`

      - `"undisclosed_data_destination"`

      - `"undisclosed_promotion_injection"`

    - `status: "completed" or "errored" or "processing"`

      `processing` while a scan runs, `completed` when it ran to completion, `errored` when it could not run. Once a scan of the version has completed, `content_scan` describes the newest completed scan, even while a later scan runs. While the scan outcome cannot be read, `status` is `errored` instead.

      - `"completed"`

      - `"errored"`

      - `"processing"`

  - `created_at: string`

    When the Plugin was created, as an RFC 3339 timestamp.

    format: date-time

  - `created_by: BetaPluginActor or null`

    Who created the Plugin; null when no creator is recorded.

    - `BetaPluginUserActor object`

      - `type: "user_actor"`

        A member of the organization.

        default: user_actor

      - `email_address: string or null`

        The member's email address; may be null, for example when they are no longer a member of the organization.

      - `user_id: string`

        The member's User ID.

    - `BetaPluginAPIActor object`

      - `type: "api_actor"`

        An Admin API key, in the same form the Compliance API activity feed uses for it.

        default: api_actor

      - `api_key_id: string`

        The key's ID.

  - `description: string or null`

    The served version's description.

  - `display_name: string or null`

    The served version's display name.

  - `latest_version_id: string`

    The ID of the newest version.

  - `manifest_version: string or null`

    The served version's manifest `version`, normalized for display, or `null`. See the Plugin Version's `manifest_version` for how the value is normalized and when it is `null`.

  - `marketplace_id: string`

    The ID of the plugin marketplace the Plugin lives in.

  - `name: string`

    Lowercase identifier, unique within its plugin marketplace. Fixed for an organization-owned Plugin's lifetime. A member-owned Plugin's name changes when its owner renames it in claude.ai, while its `id` stays the same.

  - `organization_installation_preference: BetaPluginInstallationPreference or null`

    Organization-owned Plugin: the organization-wide installation setting, which is either the Plugin's own setting or its plugin marketplace's default. Every member gets this setting unless an RBAC Group they belong to holds its own. Null for a member-owned Plugin, which has shares instead. One of `required`, `auto_install`, `available`, or `not_available`; a value this API does not yet name is returned as stored.

    - `"auto_install"`

    - `"available"`

    - `"not_available"`

    - `"required"`

  - `organization_installation_preference_inherited: boolean or null`

    Organization-owned Plugin: true while it has no organization-wide setting of its own and `organization_installation_preference` is its plugin marketplace's default. Null for a member-owned Plugin.

  - `owner: BetaPluginOwner`

    Who owns the Plugin: the organization, or the member whose personal plugin marketplace it lives in.

    - `BetaPluginOwnerOrganization object`

      - `type: "organization"`

        The Plugin lives in a plugin marketplace the organization owns.

        default: organization

    - `BetaPluginOwnerUser object`

      - `type: "user"`

        The Plugin lives in one member's personal plugin marketplace.

        default: user

      - `user_id: string`

        The member's User ID.

  - `reach: BetaPluginReach or null`

    How far the served version reaches, or `null` if it is not classified.

    `remote` means the version declares an MCP server or a CLI, or something that counts as one.

    `privileged` means the version is not `remote` and at least one of the following is true:

    - It declares a hook (of any type, even one that posts to a URL), monitor, language server, Claude Code workflow (any file in a `workflows/` folder at its root counts as one), or settings.
    - It has a skill, command, or other Markdown file whose frontmatter pre-approves tools: `allowed-tools` has any value other than an empty one or one that names only `AskUserQuestion`, `TodoWrite`, and `ToolSearch`.
    - The text of any of its skills or commands contains a shell command marked with `!` (Claude Code can run such a command when it loads that text), or text that could become such a command when an argument or a plugin option is filled in. Text in other Markdown files can count too, for example in any file named `SKILL.md`, or in every Markdown file if the server cannot tell which ones Claude Code would load.

    Otherwise the version is `contained`.

    If the frontmatter or text of a skill, command, or other Markdown file that could change the value could not be read, or was past a size limit, the version is not `contained`. It is `null` or `privileged`, or `remote` if something else it declares makes it `remote`.

    The value is normally worked out when a version is stored, under the rules in effect at that time. An older version can therefore be `null`; `contained` where the same files stored today would be `privileged`, `remote`, or `null`; or `privileged` where they would be `contained` or `remote`.

    - `"contained"`

    - `"privileged"`

    - `"remote"`

  - `served_version_id: string`

    The ID of the version claude.ai serves to members.

  - `served_version_pinned: boolean`

    True once the served version has been pinned, through Update Plugin or in claude.ai. While false, a new version normally becomes the served version when it is stored. While the newest version is not the served version, as when a version saved in claude.ai is waiting for its content scan, `served_version_id` differs from `latest_version_id`.

  - `updated_at: string`

    When the Plugin was last updated, as an RFC 3339 timestamp. It moves on a served-version change (including pinning an unpinned Plugin to the version it already serves) and, normally, on a new version. A version saved in claude.ai that waits for its content scan moves the timestamp when it becomes the served version, and not necessarily when it is stored. A change to the Plugin's installation settings or shares does not move it.

    format: date-time
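
The meaning of `content_scan.reason` depends on `status`, so a client should branch on `status` first. This is a minimal sketch of that order; `scan_next_step` and its messages are hypothetical, and it assumes JSON nulls are passed as the string `null`, as `jq -r` prints them.

```bash
# Hypothetical helper. $1: status. $2: assessment. $3: reason.
# Assumption: JSON null arrives as the literal string "null".
scan_next_step() {
  local reason
  # The beta header returns hyphenated reasons; normalize to underscores.
  reason="$(printf '%s' "$3" | tr '-' '_')"

  case "$1" in
    null)       echo "not scanned" ;;  # content_scan itself is null
    processing) echo "wait: a scan is running" ;;
    completed)
      case "$2" in
        warn|fail) echo "review: $2 (${reason})" ;;  # reason is a finding here
        *)         echo "verdict: $2" ;;
      esac ;;
    errored)
      # Here reason explains why there is no verdict.
      case "$reason" in
        scan_invalid_archive) echo "change the files and store a new version" ;;
        scan_did_not_finish)  echo "retry the scan in claude.ai if offered" ;;
        scan_unavailable)     echo "read again later, then retry if offered" ;;
        null)                 echo "ruled out by a compliance configuration" ;;
        *)                    echo "no verdict: ${reason}" ;;
      esac ;;
    *) echo "unrecognized status: $1" ;;
  esac
}

scan_next_step completed warn credential-exposure  # review: warn (credential_exposure)
```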
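
A `null` value for `reach` means the version is not classified, which is not the same as `contained`. One possible client-side policy, sketched here as an assumption rather than something the API prescribes, sends everything except `contained` to review. `reach_review` and its labels are hypothetical.

```bash
# Hypothetical helper. $1: the reach value, with JSON null passed as "null".
# Assumption: the review policy below is illustrative, not defined by the API.
reach_review() {
  case "$1" in
    contained)         echo "standard" ;;
    privileged|remote) echo "review: $1" ;;
    # null, or any value not listed on this page, is never treated as contained.
    *)                 echo "review: unclassified" ;;
  esac
}

reach_review null  # review: unclassified
```

Because `reach` is normally computed when a version is stored, a `contained` value on an older version may reflect earlier rules.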

## Example

```bash
curl "https://api.anthropic.com/v1/organizations/plugins/$PLUGIN_ID" \
    -H 'anthropic-version: 2026-10-21' \
    -H "Authorization: Bearer $ANTHROPIC_API_KEY"
```

### Response (200)

```json
{
  "id": "plugin_01JyHfbRkZvD1gW7oTqXc3Ne",
  "components": [
    {
      "description": "description",
      "name": "review-pr",
      "type": "skill"
    }
  ],
  "content_scan": {
    "assessment": "warn",
    "reason": "credential_exposure",
    "status": "completed"
  },
  "created_at": "2026-03-14T09:26:53.589793Z",
  "created_by": {
    "email_address": "user@example.com",
    "type": "user_actor",
    "user_id": "user_01WxYzAbCdEfGhJkMnPqRsTu"
  },
  "description": "Reviews pull requests against your team's conventions.",
  "display_name": "Code Review Helper",
  "latest_version_id": "pluginver_01KaZmQpRsTuVwXyZ2b4c6d8",
  "manifest_version": "1.2.0",
  "marketplace_id": "marketplace_01HxQ3v9KpZ2mTn8RwLc4Ys7",
  "name": "code-review-helper",
  "organization_installation_preference": "auto_install",
  "organization_installation_preference_inherited": true,
  "owner": {
    "type": "organization"
  },
  "reach": "contained",
  "served_version_id": "pluginver_01K9wPcHd4Rm2Tx8Vq6Ln3Sb",
  "served_version_pinned": true,
  "type": "plugin",
  "updated_at": "2026-03-14T09:26:53.589793Z"
}
```
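
In this response, `served_version_id` differs from `latest_version_id` and `served_version_pinned` is true. A minimal sketch of reading those three fields together follows; both functions and their messages are hypothetical, and the second assumes `jq` is installed and the response was saved to a file.

```bash
# Hypothetical helper. $1: latest_version_id. $2: served_version_id.
# $3: served_version_pinned ("true" or "false").
describe_rollout() {
  if [ "$1" = "$2" ]; then
    if [ "$3" = "true" ]; then
      echo "pinned to the newest version"
    else
      echo "serving the newest version"
    fi
  elif [ "$3" = "true" ]; then
    echo "pinned to an older version"
  else
    # For example, a version saved in claude.ai is waiting for its content scan.
    echo "newest version is not served yet"
  fi
}

# Hypothetical wrapper. $1: path to a saved response. Assumes jq is installed.
describe_rollout_file() {
  describe_rollout \
    "$(jq -r '.latest_version_id' "$1")" \
    "$(jq -r '.served_version_id' "$1")" \
    "$(jq -r '.served_version_pinned' "$1")"
}

# Values from the response above; prints: pinned to an older version
describe_rollout pluginver_01KaZmQpRsTuVwXyZ2b4c6d8 pluginver_01K9wPcHd4Rm2Tx8Vq6Ln3Sb true
```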
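
The installation fields are also read together: `owner.type` says whether a setting applies at all, and `organization_installation_preference_inherited` says where it comes from. A minimal sketch, with `describe_installation` and its messages as hypothetical names:

```bash
# Hypothetical helper. $1: owner.type.
# $2: organization_installation_preference.
# $3: organization_installation_preference_inherited.
describe_installation() {
  if [ "$1" = "user" ]; then
    # Member-owned Plugins have shares; both preference fields are null.
    echo "member-owned: uses shares"
  elif [ "$3" = "true" ]; then
    echo "$2 (marketplace default)"
  else
    echo "$2 (set on the Plugin)"
  fi
}

# Values from the response above; prints: auto_install (marketplace default)
describe_installation organization auto_install true
```

The preference is printed as received rather than matched against a fixed list, since a value this API does not yet name is returned as stored. The result is the organization-wide setting only; an RBAC Group's own setting can still apply to a given member.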