---
title: Get Plugin Marketplace
url: https://platform.claude.com/docs/en/api/beta/organization/plugin_marketplaces/retrieve
---

# Get Plugin Marketplace

**GET** `/v1/organizations/plugin_marketplaces/{marketplace_id}`

Retrieve a plugin marketplace by ID.

**Accepted credentials:** an Admin API key with the `read:plugins` or `read:org_audit` scope, or a Compliance Access Key with the `read:compliance_org_data` scope. The `read:compliance_org_data` scope is accepted only while the Compliance API is enabled.

**Rate limit:** 300 requests per minute, shared by all Plugins API `GET` and validation requests. The limit applies to the organization the key was created in (the parent organization, if the key has no organization of its own).
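
Because the limit is shared, each client has only part of the budget. A minimal sketch of the arithmetic, assuming the clients split the budget evenly and send requests at a steady rate; `pace_ms` is a hypothetical helper, not part of the API.

```bash
RATE_LIMIT_PER_MINUTE=300

# Hypothetical helper: milliseconds each client waits between requests.
# Assumption: the given number of clients split the shared limit evenly.
pace_ms() {
  clients=${1:-1}
  echo $(( 60000 * clients / RATE_LIMIT_PER_MINUTE ))
}

pace_ms 1   # prints 200
pace_ms 3   # prints 600
```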

The `anthropic-beta: ce-plugins-2026-09-01` header is accepted but not required. A request without it must send `anthropic-version`. The Plugins API is available to Claude Enterprise organizations only. It is not available to Claude Platform (Claude Console) organizations, or to organizations with HIPAA readiness enabled.
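
The header rule allows two request shapes, sketched here as hypothetical shell functions. The sketch assumes the base URL, `anthropic-version` value, and `Authorization` header used in the Example section of this page.

```bash
BASE_URL="https://api.anthropic.com/v1/organizations/plugin_marketplaces"

# Hypothetical helper: sends the optional beta header. $1 is the marketplace ID.
get_with_beta_header() {
  curl "$BASE_URL/$1" \
    -H 'anthropic-beta: ce-plugins-2026-09-01' \
    -H "Authorization: Bearer $ANTHROPIC_API_KEY"
}

# Hypothetical helper: omits the beta header, so anthropic-version is required.
get_with_version_header() {
  curl "$BASE_URL/$1" \
    -H 'anthropic-version: 2026-10-21' \
    -H "Authorization: Bearer $ANTHROPIC_API_KEY"
}
```

For example, run `get_with_version_header "$MARKETPLACE_ID"` with `ANTHROPIC_API_KEY` set.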

## Path parameters

- `marketplace_id: string`

  ID of the plugin marketplace (prefixed `marketplace_`).

## Query parameters

- `organization_id: optional string`

  For a `read:org_audit` or `read:compliance_org_data` key created for all of a parent organization's linked organizations, this names a child organization of that parent to read instead of the organization the key was created in. Pass the organization's UUID or its `org_`-prefixed ID; a value that is neither returns a 400. An organization that is not a child of the key's parent, or where the Plugins API is not available, returns a 404.

  Any other key may pass only its own organization's ID here; another organization returns a 404. A key with no organization of its own must always pass `organization_id`.
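
A minimal sketch of reading a child organization's plugin marketplace, with a local format check that catches values the API would reject with a 400. Both function names are hypothetical, and the check assumes a hyphenated UUID or any non-empty text after `org_`, since the exact ID format is not specified here.

```bash
# Hypothetical helper: succeeds if $1 looks like a UUID or an org_-prefixed ID.
# Assumption: any non-empty suffix after org_ is treated as plausible.
looks_like_org_id() {
  printf '%s\n' "$1" | grep -Eq \
    '^(org_.+|[0-9a-fA-F]{8}(-[0-9a-fA-F]{4}){3}-[0-9a-fA-F]{12})$'
}

# Hypothetical helper: $1 is the marketplace ID, $2 is the organization to read.
get_marketplace_for_org() {
  if ! looks_like_org_id "$2"; then
    echo "organization_id must be a UUID or an org_-prefixed ID" >&2
    return 1
  fi
  # --get sends the URL-encoded value as a query parameter.
  curl --get "https://api.anthropic.com/v1/organizations/plugin_marketplaces/$1" \
    --data-urlencode "organization_id=$2" \
    -H 'anthropic-version: 2026-10-21' \
    -H "Authorization: Bearer $ANTHROPIC_API_KEY"
}
```

The local check covers format only; whether the key may read that organization is still decided by the API.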

## Headers

- `"anthropic-version": optional string`

  The version of the Claude API you want to use. Required when the request does not send `anthropic-beta: ce-plugins-2026-09-01`.

  Read more in the [versioning and version history documentation](https://platform.claude.com/docs/en/api/versioning?sdk=http).

- `"anthropic-beta": optional array of AnthropicBeta`

  Optional header to specify the beta version(s) you want to use.

  - `string`

  - `"computer-use-2024-10-22"`

  - `"computer-use-2025-01-24"`

  - `"output-128k-2025-02-19"`

  - `"mcp-client-2025-04-04"`

  - `"mcp-client-2025-11-20"`

  - `"dev-full-thinking-2025-05-14"`

  - `"interleaved-thinking-2025-05-14"`

  - `"code-execution-2025-05-22"`

  - `"context-1m-2025-08-07"`

  - `"context-management-2025-06-27"`

  - `"model-context-window-exceeded-2025-08-26"`

  - `"fast-mode-2026-02-01"`

  - `"output-300k-2026-03-24"`

  - `"user-profiles-2026-03-24"`

  - `"user-profiles-2026-08-18"`

  - `"user-profiles-2026-09-04"`

  - `"advisor-tool-2026-03-01"`

  - `"managed-agents-2026-04-01"`

  - `"dreaming-2026-04-21"`

  - `"thinking-token-count-2026-05-13"`

  - `"server-side-fallback-2026-06-01"`

  - `"server-side-fallback-2026-07-01"`

  - `"fallback-credit-2026-06-01"`

  - `"fallback-credit-2026-07-01"`

  - `"agent-memory-2026-07-22"`

  - `"mid-conversation-tool-changes-2026-07-01"`

  - `"compact-2026-01-12"`

  - `"computer-use-2025-11-24"`

  - `"mcp-tunnels-2026-06-22"`

  - `"structured-outputs-2025-11-13"`

  - `"task-budgets-2026-03-13"`

  - `"thinking-display-updates-2026-08-18"`

  - `"mid-conversation-output-config-2026-07-01"`

  - `"thinking-binding-controls-2026-08-01"`

  - `"mid-conversation-system-clear-at-2026-08-21"`

  - `"compact-2026-09-04"`

  - `"inline-tools-2026-09-15"`

  - `"mcp-client-2026-09-15"`

  - `"ce-plugins-2026-09-01"`

  - `"spend-limit-reads-2026-09-26"`

  - `"telemetry-destinations-2026-08-11"`

  - `"webhooks-2026-10-07"`

  - `"admin-user-sign-out-2026-10-08"`

  - `"message-threads-2026-08-12"`

  - `"analytics-usage-cost-2026-08-24"`

  - `"experimental-claude-tag-2026-10-21"`

  - `"admin-ip-allowlist-2026-10-22"`

  - `"ce-claude-code-managed-settings-2026-10-06"`

  - `"ce-connectors-2026-09-16"`

  - `"ce-project-tags-2026-10-09"`

  - `"efs-2026-10-01"`

  - `"google-managed-data-controls-2026-09-01"`

  - `"mcp-client-2026-11-21"`

  - `"platform-efs-attestation-2026-11-05"`

  - `"resumption-2026-10-08"`

  - `"thinking-display-titles-2026-12-01"`

  - `"user-profiles-billing-2026-10-01"`

## Returns

- `BetaPluginMarketplace object`

  - `type: "plugin_marketplace"`

    Always `plugin_marketplace`.

    default: plugin_marketplace

  - `id: string`

    The plugin marketplace's ID, prefixed `marketplace_`.

  - `created_at: string`

    RFC 3339. When the plugin marketplace was created.

    format: date-time

  - `default_installation_preference: BetaPluginInstallationPreference or null`

    For an organization plugin marketplace, the organization-wide setting applied to every Plugin in it that has no setting of its own. Null for a member's personal plugin marketplace. One of `required`, `auto_install`, `available`, `not_available`; a value this API does not yet name is returned as stored.

    - `"auto_install"`

    - `"available"`

    - `"not_available"`

    - `"required"`

  - `last_sync_ended_at: string or null`

    RFC 3339. When the most recently finished synchronization attempt ended, whatever its outcome. For a repository plugin marketplace on which no synchronization has run yet, the time the plugin marketplace was created. Null for a plugin marketplace that is not synchronized from a repository.

    format: date-time

  - `last_sync_read_sha: string or null`

    The commit read by the last synchronization attempt that reached the repository, whether or not its content was then accepted (see `sync_status`). An attempt that ends in `failed_auth` or `failed_transient` leaves this value unchanged. Null until an attempt has first read the repository, and for a plugin marketplace that is not synchronized from a repository.

  - `name: string`

    The plugin marketplace's name, fixed for its lifetime.

  - `owner: BetaPluginOwner`

    The plugin marketplace's owner: the organization, or the member whose personal plugin marketplace it is.

    - `BetaPluginOwnerOrganization object`

      - `type: "organization"`

        The Plugin lives in a plugin marketplace the organization owns.

        default: organization

    - `BetaPluginOwnerUser object`

      - `type: "user"`

        The Plugin lives in one member's personal plugin marketplace.

        default: user

      - `user_id: string`

        The member's User ID.

  - `source: BetaPluginMarketplaceSource`

    Where the plugin marketplace's Plugins come from: `manual` when they are uploaded, or `github`, `gitlab` or `public_git` when they are synchronized from the Git repository the owner connected. Nothing can be uploaded to a repository-synchronized plugin marketplace. `directory` is Anthropic's own catalog, which this API does not list. A value this API does not yet name is returned as stored.

    - `"directory"`

    - `"github"`

    - `"gitlab"`

    - `"manual"`

    - `"public_git"`

  - `sync_status: "failed_auth" or "failed_content" or "failed_limits" or 3 more or null`

    Outcome of the plugin marketplace's most recent synchronization: one of `success`, `in_progress`, `failed_content`, `failed_transient`, `failed_auth`, `failed_limits`; a value this API does not yet name is returned as stored. Null until a synchronization is first attempted, so it is always null for a `manual` plugin marketplace.

    - `"failed_auth"`

    - `"failed_content"`

    - `"failed_limits"`

    - `"failed_transient"`

    - `"in_progress"`

    - `"success"`

## Example

```bash
curl "https://api.anthropic.com/v1/organizations/plugin_marketplaces/$MARKETPLACE_ID" \
    -H 'anthropic-version: 2026-10-21' \
    -H "Authorization: Bearer $ANTHROPIC_API_KEY"
```

### Response (200)

```json
{
  "id": "marketplace_01HxQ3v9KpZ2mTn8RwLc4Ys7",
  "created_at": "2026-03-14T09:26:53.589793Z",
  "default_installation_preference": "auto_install",
  "last_sync_ended_at": "2026-03-14T09:26:53.589793Z",
  "last_sync_read_sha": "9fceb02d0ae598e95dc970b74767f19372d61af8",
  "name": "engineering-tools",
  "owner": {
    "type": "organization"
  },
  "source": "directory",
  "sync_status": "success",
  "type": "plugin_marketplace"
}
```
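
One way to use this response is to poll until `sync_status` is no longer `in_progress`. This is a minimal sketch: `wait_for_sync`, the 10-second interval, and the 30-attempt cap are assumptions, and the `sed` extraction is a shortcut that a real JSON parser should replace in production.

```bash
# Hypothetical helper: prints the final sync_status for marketplace ID $1.
# Assumptions: a 10-second interval and a 30-attempt cap.
wait_for_sync() {
  attempts=0
  while [ "$attempts" -lt 30 ]; do
    body=$(curl --fail --silent --show-error \
      "https://api.anthropic.com/v1/organizations/plugin_marketplaces/$1" \
      -H 'anthropic-version: 2026-10-21' \
      -H "Authorization: Bearer $ANTHROPIC_API_KEY") || return 1
    # Extracts the quoted value; a JSON null yields an empty string.
    sync_status=$(printf '%s\n' "$body" |
      sed -n 's/.*"sync_status": *"\([^"]*\)".*/\1/p')
    if [ "$sync_status" != "in_progress" ]; then
      echo "${sync_status:-null}"
      return 0
    fi
    attempts=$((attempts + 1))
    sleep 10
  done
  echo "synchronization still in progress" >&2
  return 1
}
```

Each poll counts against the shared limit of 300 requests per minute, which is why the loop sleeps between attempts.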