---
title: Get Plugin Usage
url: https://platform.claude.com/docs/en/api/beta/organization/analytics/plugins/list
---

# Get Plugin Usage

**GET** `/v1/organizations/analytics/plugins`

Get per-plugin install and invocation usage for a given day or date range, with pagination.

Returns plugin usage metrics for the organization across Claude Code,
Cowork, and Chat and Cowork unified (Cowork's features inside claude.ai
chat), sorted by plugin name by default. The `plugin_name` value
`third-party` is an aggregate bucket, not a plugin: it collects plugin
activity, from any surface, for which the reporting client did not provide
a plugin name. As a result, an organization's own plugins can contribute
both to their own named rows and to this bucket.

The `plugin_name` value `anthropic-skills` is usually not a plugin that
members installed. It collects use of skills that the Claude desktop app
adds to some of the Cowork and Claude Code sessions it runs, such as
Anthropic's built-in skills and skills enabled on a member's account.
Skills used in chat or in cloud sessions almost never add to this row, so
its counts can fall even when skill use does not, for example when work
moves to chat or cloud sessions after Chat and Cowork unified is turned on.

Skill use recorded without any plugin does not appear in any `/plugins`
row. `third-party` does not collect it, because that row covers plugins
whose name was not provided. Outside those desktop sessions, such use can
include skills enabled on a member's account. Use `/skills` to track skill
use.
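
Because `third-party` and `anthropic-skills` arrive in the same list as named plugins, a report may want to label them separately. The following is a minimal sketch; the helper `plugin_row_kind` and the labels it prints are hypothetical, not part of the API.

```bash
# Hypothetical helper: label a row by its plugin_name value.
# The three labels are illustrative only.
plugin_row_kind() {
  case "$1" in
    third-party)      echo "unnamed-bucket" ;; # client reported no plugin name
    anthropic-skills) echo "desktop-skills" ;; # usually skills the desktop app adds
    *)                echo "named-plugin" ;;
  esac
}

# Print each sample name next to its label.
for name in serena third-party anthropic-skills; do
  printf '%s\t%s\n' "$name" "$(plugin_row_kind "$name")"
done
```

A named row may understate a plugin's activity, since some of that activity can land in `third-party`.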

Use `group_by[]` to break usage out per member, per RBAC group, or per
product surface, and `filter[]` to scope results; the parameter
descriptions list the supported dimensions. Requires an API key with the
`read:analytics` scope. `starting_date` and `ending_date` select
range-rollup mode, as they do on `/skills`.
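
These options can be combined in one request. The sketch below asks for a range rollup, grouped by RBAC group and scoped to two products. The wrapper name `plugin_usage_by_group` and the dates are hypothetical, and it assumes `ANTHROPIC_API_KEY` holds a key with the `read:analytics` scope.

```bash
# Hypothetical wrapper: usage per RBAC group over the range [$1, $2).
# -G sends the --data-urlencode pairs as a GET query string.
# The two product filters share a dimension, so they are combined with OR.
plugin_usage_by_group() {
  curl -sS -G https://api.anthropic.com/v1/organizations/analytics/plugins \
      -H 'anthropic-version: 2026-10-21' \
      -H "Authorization: Bearer $ANTHROPIC_API_KEY" \
      --data-urlencode "starting_date=$1" \
      --data-urlencode "ending_date=$2" \
      --data-urlencode 'group_by[]=rbac_group_id' \
      --data-urlencode 'filter[]=product:cowork' \
      --data-urlencode 'filter[]=product:claude_code'
}

# Usage (all of March, since ending_date is exclusive):
#   plugin_usage_by_group 2026-03-01 2026-04-01
```

A user can belong to several groups on the same day, so the grouped rows can sum above the organization total.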

## Query parameters

- `date: optional string`

  UTC date in YYYY-MM-DD format. The day to get plugin usage for. Data is typically available with a 1-day lag (varies by query; the error for a too-recent date names the latest available day) and may be revised by a few percent over the following days. No earlier than 2026-01-01.

  format: date

- `ending_date: optional string`

  UTC date in YYYY-MM-DD format. End of the date range (exclusive); only valid with `starting_date`. Data is typically available with a 1-day lag (varies by query; the error for a too-recent date names the latest available day), so this can be at most today. When omitted, it defaults to today, resolved once when the first page is served and reused for the rest of the pagination sequence. At most 366 days after `starting_date`.

  format: date

- `"filter[]": optional array of string`

  Filters as `dimension:value`, e.g. `filter[]=rbac_group_id:{id}`. Repeat the parameter to add filters: values within one dimension are combined with OR, and different dimensions are combined with AND. Supported dimensions on this endpoint: `plugin_name`, `product`, `rbac_group_id`, `user_id`. An unsupported dimension returns 400. At most 100 entries.

  Value forms: `plugin_name` matches case-insensitively. `product` is `chat_cowork_unified`, `claude_code`, or `cowork` (the only surfaces with plugin attribution); `chat_cowork_unified` is accepted only where Chat and Cowork unified is available. `rbac_group_id` takes the tagged ID (`rbac_group_...`, as emitted in responses and by the spend-limits API) or a bare group UUID, and matches users who held the group at any point during each covered UTC day (time-of-usage attribution). `user_id` takes a tagged user ID (`user_...`), as emitted in responses.

  maxItems: 100

- `"group_by[]": optional array of BetaAnalyticsPluginGroupBy`

  Dimensions to break results out by (e.g. `group_by[]=user_id`). Supported on this endpoint: `product`, `rbac_group_id`, `user_id`. On this endpoint `product` takes the values `chat_cowork_unified`, `claude_code`, or `cowork` only (the surfaces with plugin attribution). Grouped rows carry the requested dimension values as additional fields and paginate like ungrouped responses via `next_page`; an unsupported dimension returns 400. `rbac_group_id` attributes a user to every group they held at any point during each covered UTC day, so grouped rows are not an exclusive partition and can sum above org-level totals. At most 100 entries.

  maxItems: 100

  - `"product"`

  - `"rbac_group_id"`

  - `"user_id"`

- `limit: optional number`

  Number of results per page (1-1000, default 100).

  minimum: 1, maximum: 1000

- `order: optional BetaAnalyticsOrder`

  Sort direction: `asc` or `desc`. Defaults to `asc` for the endpoint's sort column and to `desc` when `order_by` names a metric (a top-N ranking). Applies to `order_by`, or to the endpoint's default sort field when `order_by` is omitted.

  - `"asc"`

  - `"desc"`

- `order_by: optional string`

  Sort field. Supported on this endpoint: `plugin_name`, `distinct_user_count`, `install_count`, `invocation_count`. An unsupported value returns 400. The default is `plugin_name`. Sending `order_by`, or sending `order` without `order_by`, returns 400 if the request also has `group_by[]` or a filter on `product`, `rbac_group_id`, or `user_id`.

- `page: optional string`

  Opaque cursor from a previous response's `next_page` field.

- `starting_date: optional string`

  UTC date in YYYY-MM-DD format. Start of a date range (inclusive). Use either `date` or `starting_date`, not both. Data is typically available with a 1-day lag (varies by query; the error for a too-recent date names the latest available day) and may be revised by a few percent over the following days. No earlier than 2026-01-01.

  Enables rollup mode: one row per entity, aggregated over the whole range. Addable counters are summed across days, and a distinct count is never summed where summing could double-count. Instead, a distinct count's range value is recomputed exactly over the window, approximate (typical error under 2%), null, or, for the creation-event counts whose per-day values cannot overlap, a per-day sum that is itself exact. Each field's own description says which applies.

  format: date
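
Several of the parameters above cannot be combined. A client could check for those conflicts before sending a request. The helper `check_plugin_params` is hypothetical, takes parameters as `name=value` arguments, and covers only three of the documented rules.

```bash
# Hypothetical preflight check for three documented parameter conflicts.
check_plugin_params() {
  local date="" start="" end="" order="" order_by="" scoped="" arg
  for arg in "$@"; do
    case "$arg" in
      date=*)             date=1 ;;
      starting_date=*)    start=1 ;;
      ending_date=*)      end=1 ;;
      order=*)            order=1 ;;
      order_by=*)         order_by="${arg#order_by=}" ;;
      # Grouping and these three filter dimensions rule out order_by=plugin_name
      # and order without order_by.
      'group_by[]='*|'filter[]=product:'*|'filter[]=rbac_group_id:'*|'filter[]=user_id:'*)
        scoped=1 ;;
    esac
  done

  if [ -n "$date" ] && [ -n "$start" ]; then
    echo "use either date or starting_date, not both" >&2
    return 1
  fi
  if [ -n "$end" ] && [ -z "$start" ]; then
    echo "ending_date requires starting_date" >&2
    return 1
  fi
  if [ -n "$scoped" ] && { [ "$order_by" = plugin_name ] || { [ -n "$order" ] && [ -z "$order_by" ]; }; }; then
    echo "order_by=plugin_name, or order without order_by, conflicts with group_by[] or this filter" >&2
    return 1
  fi
  return 0
}

# A plugin_name filter does not conflict with sorting, so this prints "ok".
check_plugin_params date=2026-03-01 order_by=invocation_count \
    'filter[]=plugin_name:serena' && echo ok
```

The server remains the authority: date bounds, the 366-day range limit, and entry limits are not checked here.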

## Headers

- `"anthropic-version": optional string`

  The version of the Claude API you want to use.

  Read more about [versioning and our version history](https://platform.claude.com/docs/en/api/versioning?sdk=http).

## Returns

- `data: array of BetaAnalyticsPluginActivity`

  - `claude_code_metrics: BetaAnalyticsPluginClaudeCodeMetrics`

    Claude Code activity metrics for a single plugin on a given day.

    - `distinct_session_plugin_used_count: number or null`

      Number of distinct Claude Code sessions in which the plugin was invoked. Null on aggregated rows where a distinct count cannot be computed.

  - `cowork_metrics: BetaAnalyticsPluginCoworkMetrics`

    Cowork activity metrics for a single plugin on a given day.

    - `distinct_session_plugin_used_count: number or null`

      Number of distinct Cowork sessions in which the plugin was invoked. Null on aggregated rows where a distinct count cannot be computed.

  - `distinct_user_count: number`

    Number of distinct users with recorded install or invocation activity for the plugin on the requested day (install-only users count). In date-range mode, this is recomputed as an exact distinct count over the requested window, never a sum of per-day values.

  - `install_count: number or null`

    Number of distinct users who installed the plugin on the requested day. In date-range mode, this is recomputed as an exact distinct count over the requested window, never a sum of per-day values.

  - `invocation_count: number`

    Number of plugin invocations on the requested day.

  - `organization_plugin_id: string or null`

    ID of the organization's own plugin that matches this row, or null if there's no match or the ID is unknown. The Plugins API uses the same ID. Usage reported for this ID may include other plugins with the same name. A future API version will move this ID to `plugin_id`.

  - `plugin_id: string or null`

    Same as `qualified_plugin_name`. A future API version will return the plugin's ID here instead.

  - `plugin_name: string`

    Name of the plugin.

  - `qualified_plugin_name: string or null`

    Plugin and marketplace name (e.g. `serena@claude-plugins-official`). Null if it isn't known.

  - `chat_cowork_unified_metrics: optional BetaAnalyticsPluginChatCoworkUnifiedMetrics or null`

    Plugin use recorded while members had Chat and Cowork unified (Cowork's features inside claude.ai chat) turned on. A count is null in date-range mode where it cannot be computed. Omitted from the response where Chat and Cowork unified is not available.

    - `distinct_session_plugin_used_count: number or null`

      Same measure as `cowork_metrics.distinct_session_plugin_used_count`, for activity recorded while members had Chat and Cowork unified turned on. Null on aggregated rows where a distinct count cannot be computed.

  - `product: optional string or null`

    Product that produced this row's activity: one of `chat`, `claude_code`, `cowork`, `office_agent`, or `chat_cowork_unified` (Chat and Cowork unified). These are the canonical Cost & Usage product names; an `office_agent` row's per-surface breakdown is in its `office_metrics`. On `/plugins` only `cowork`, `claude_code` and `chat_cowork_unified` occur (the only surfaces with plugin attribution); on `/artifacts` only `chat`, `claude_code`, `cowork` and `chat_cowork_unified` occur (the surfaces that create artifacts); `/apps/chat/projects` does not support the product dimension (a `product` entry in `group_by[]` or `filter[]` there is rejected). Present only when the request grouped by `product`.

  - `rbac_group_id: optional string or null`

    Tagged RBAC group identifier (`rbac_group_...`), matching the spend-limits API spelling. Present only when the request grouped by `rbac_group_id`.

  - `rbac_group_name: optional string or null`

    Resolved RBAC group display name, alongside `rbac_group_id` when name resolution is available. Null if the group has been deleted or its name could not be resolved; `rbac_group_id` remains the stable key.

  - `user_id: optional string or null`

    Tagged user identifier (e.g. `user_...`). Present only when the request grouped by `user_id`.

- `next_page: string or null`

  Opaque cursor for the next page, or null if there are no more results.
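
To see why a date-range `distinct_user_count` can be lower than the sum of its daily values, consider a small made-up activity log for one plugin. The users and dates are hypothetical, and the sketch illustrates the counting rule rather than the service's implementation.

```bash
# Hypothetical activity log for one plugin: one "day user" pair per line.
activity='2026-03-01 user_a
2026-03-01 user_b
2026-03-02 user_a
2026-03-02 user_c'

# Summing per-day distinct counts equals counting unique (day, user) pairs.
daily_sum=$(printf '%s\n' "$activity" | sort -u | wc -l | tr -d ' ')

# A window-level distinct count drops the day and counts unique users.
window_distinct=$(printf '%s\n' "$activity" | cut -d' ' -f2 | sort -u | wc -l | tr -d ' ')

echo "sum of daily counts: $daily_sum"        # 4 (user_a counted twice)
echo "distinct over window: $window_distinct" # 3
```

For a multi-day figure, request the range with `starting_date` instead of adding up single-day responses.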

## Example

```bash
curl https://api.anthropic.com/v1/organizations/analytics/plugins \
    -H 'anthropic-version: 2026-10-21' \
    -H "Authorization: Bearer $ANTHROPIC_API_KEY"
```
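
The same request can be turned into a top-N ranking for one day by adding `date`, `order_by`, and `limit`. The wrapper name `top_plugins`, its default of 10 results, and the sample date are hypothetical.

```bash
# Hypothetical wrapper: the $2 most-invoked plugins (default 10) on day $1.
# order is omitted because it defaults to desc when order_by names a metric.
top_plugins() {
  curl -sS -G https://api.anthropic.com/v1/organizations/analytics/plugins \
      -H 'anthropic-version: 2026-10-21' \
      -H "Authorization: Bearer $ANTHROPIC_API_KEY" \
      --data-urlencode "date=$1" \
      --data-urlencode 'order_by=invocation_count' \
      --data-urlencode "limit=${2:-10}"
}

# Usage:
#   top_plugins 2026-03-01 5
```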

### Response (200)

```json
{
  "data": [
    {
      "claude_code_metrics": {
        "distinct_session_plugin_used_count": 0
      },
      "cowork_metrics": {
        "distinct_session_plugin_used_count": 0
      },
      "distinct_user_count": 0,
      "install_count": 0,
      "invocation_count": 0,
      "organization_plugin_id": "organization_plugin_id",
      "plugin_id": "plugin_id",
      "plugin_name": "plugin_name",
      "qualified_plugin_name": "qualified_plugin_name",
      "chat_cowork_unified_metrics": {
        "distinct_session_plugin_used_count": 0
      },
      "product": "product",
      "rbac_group_id": "rbac_group_id",
      "rbac_group_name": "rbac_group_name",
      "user_id": "user_id"
    }
  ],
  "next_page": "next_page"
}
```
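
To read every row, pass each response's `next_page` value back as `page` until it is null. This is a minimal sketch: the function `list_plugin_usage` is hypothetical, it assumes `jq` is installed, and it assumes the original query parameters are resent with each page.

```bash
# Hypothetical pager: print "name<TAB>invocations<TAB>installs" for day $1.
list_plugin_usage() {
  local day="$1" page="" body
  while :; do
    # Assumption: the original parameters are repeated on every page.
    set -- --data-urlencode "date=$day" --data-urlencode 'limit=1000'
    if [ -n "$page" ]; then
      set -- "$@" --data-urlencode "page=$page"
    fi

    # -f makes curl exit non-zero on HTTP errors such as 400.
    body=$(curl -fsS -G https://api.anthropic.com/v1/organizations/analytics/plugins \
        -H 'anthropic-version: 2026-10-21' \
        -H "Authorization: Bearer $ANTHROPIC_API_KEY" \
        "$@") || return 1

    # Fall back where qualified_plugin_name or install_count is null.
    printf '%s' "$body" | jq -r '.data[]
        | [(.qualified_plugin_name // .plugin_name),
           .invocation_count,
           (.install_count // "n/a")]
        | @tsv'

    # A null next_page yields an empty string, which ends the loop.
    page=$(printf '%s' "$body" | jq -r '.next_page // empty')
    [ -n "$page" ] || break
  done
}

# Usage:
#   list_plugin_usage 2026-03-01
```

The sketch reads `qualified_plugin_name` rather than `plugin_id` because a future API version will return the plugin's ID in `plugin_id`.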