---
title: Get Plugin Version
url: https://platform.claude.com/docs/en/api/beta/organization/plugins/versions/retrieve
---

# Get Plugin Version

**GET** `/v1/organizations/plugins/{plugin_id}/versions/{version}`

Retrieve one version of a Plugin by its ID, or the Plugin's newest version.

**Accepted credentials:** an Admin API key with the `read:plugins` or `read:org_audit` scope, or a Compliance Access Key with the `read:compliance_org_data` scope. The `read:compliance_org_data` scope is accepted only while the Compliance API is enabled.

**Rate limit:** 300 requests per minute for the organization the key was created in (the parent organization, if the key has no organization of its own), shared by all Plugins API `GET` and validation requests.
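
Because the budget is shared, each client has to slow down as more clients draw on it. A minimal sketch of the pacing arithmetic, assuming the clients split the limit evenly and send no other Plugins API traffic; `min_delay_ms` is a hypothetical helper, not part of the API.

```bash
# Documented limit, shared by all Plugins API GET and validation requests.
LIMIT_PER_MINUTE=300

# Hypothetical helper: minimum delay in milliseconds between one client's
# requests when $1 clients split the limit evenly (assumption). Rounds up so
# the combined rate never exceeds the limit.
min_delay_ms() {
  echo $(( (60000 * $1 + LIMIT_PER_MINUTE - 1) / LIMIT_PER_MINUTE ))
}

min_delay_ms 1  # 200
min_delay_ms 4  # 800
```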

The `anthropic-beta: ce-plugins-2026-09-01` header is accepted but not required. A request without it must send `anthropic-version`. The Plugins API is available to Claude Enterprise organizations only. It is not available to Claude Platform (Claude Console) organizations, or to organizations with HIPAA readiness enabled.
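
A minimal sketch of the two valid header choices. `header_for` and `get_plugin_version` are hypothetical helpers, and the `anthropic-version` value and `Authorization` header are copied from this page's curl example.

```bash
# Hypothetical helper: print the beta header when $1 is "beta", otherwise the
# anthropic-version header that a request without the beta header must send.
header_for() {
  if [ "$1" = beta ]; then
    echo 'anthropic-beta: ce-plugins-2026-09-01'
  else
    echo 'anthropic-version: 2026-10-21'
  fi
}

# Hypothetical helper: $1 is the header mode, $2 the Plugin ID, $3 the version.
get_plugin_version() {
  curl -sS "https://api.anthropic.com/v1/organizations/plugins/$2/versions/$3" \
    -H "$(header_for "$1")" \
    -H "Authorization: Bearer $ANTHROPIC_API_KEY"
}
```

The choice is visible in the response: with the beta header, `content_scan.reason` values use hyphens in place of underscores.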

## Path parameters

- `plugin_id: string`

  ID of the Plugin (prefixed `plugin_`).

- `version: string`

  ID of the Plugin Version (prefixed `pluginver_`), or `latest` for the newest one.
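
The two prefixes are easy to swap, so a client can check them before sending a request. A minimal sketch, assuming only the documented prefixes are checked; `version_path` is a hypothetical helper and the IDs come from this page's sample response.

```bash
# Hypothetical helper: print the request path for Plugin $1 and version $2,
# or fail when either argument lacks its documented prefix.
version_path() {
  case "$1" in
    plugin_?*) ;;
    *) echo "not a Plugin ID: $1" >&2; return 1 ;;
  esac
  case "$2" in
    pluginver_?* | latest) ;;
    *) echo "not a Plugin Version ID or latest: $2" >&2; return 1 ;;
  esac
  echo "/v1/organizations/plugins/$1/versions/$2"
}

version_path plugin_01JyHfbRkZvD1gW7oTqXc3Ne latest
version_path plugin_01JyHfbRkZvD1gW7oTqXc3Ne pluginver_01KaZmQpRsTuVwXyZ2b4c6d8
```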

## Query parameters

- `organization_id: optional string`

  Lets a `read:org_audit` or `read:compliance_org_data` key created for all of a parent organization's linked organizations read a child organization of that parent instead of the organization the key was created in. Pass the organization's UUID or its `org_`-prefixed ID; a value in neither format returns a 400. An organization that is not a child of the key's parent, or one where the Plugins API is not available, returns a 404.

  Any other key may pass only its own organization's ID; any other organization returns a 404. A key with no organization of its own must always pass `organization_id`.
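
The 400 case depends only on the value's format, so it can be caught locally; the 404 cases depend on the key and the organization and can be detected only by the API. A minimal sketch; `org_query` and both sample values are hypothetical.

```bash
# Hypothetical helper: print the query string for $1, or fail when $1 is
# neither a UUID nor an org_-prefixed ID.
org_query() {
  hex='[0-9a-fA-F]'
  uuid="$hex{8}(-$hex{4}){3}-$hex{12}"
  if printf '%s\n' "$1" | grep -Eqx "$uuid|org_.+"; then
    echo "?organization_id=$1"
  else
    echo "neither a UUID nor an org_ ID: $1" >&2
    return 1
  fi
}

# Hypothetical organization identifiers.
org_query org_01Example
org_query 123e4567-e89b-12d3-a456-426614174000
```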

## Headers

- `"anthropic-version": optional string`

  The version of the Claude API you want to use. Required when the request does not send `anthropic-beta: ce-plugins-2026-09-01`.

  Read more in [versioning and version history](https://platform.claude.com/docs/en/api/versioning?sdk=http).

- `"anthropic-beta": optional array of AnthropicBeta`

  Optional header to specify the beta version(s) you want to use.

  - `string`

  - `"computer-use-2024-10-22"`

  - `"computer-use-2025-01-24"`

  - `"output-128k-2025-02-19"`

  - `"mcp-client-2025-04-04"`

  - `"mcp-client-2025-11-20"`

  - `"dev-full-thinking-2025-05-14"`

  - `"interleaved-thinking-2025-05-14"`

  - `"code-execution-2025-05-22"`

  - `"context-1m-2025-08-07"`

  - `"context-management-2025-06-27"`

  - `"model-context-window-exceeded-2025-08-26"`

  - `"fast-mode-2026-02-01"`

  - `"output-300k-2026-03-24"`

  - `"user-profiles-2026-03-24"`

  - `"user-profiles-2026-08-18"`

  - `"user-profiles-2026-09-04"`

  - `"advisor-tool-2026-03-01"`

  - `"managed-agents-2026-04-01"`

  - `"dreaming-2026-04-21"`

  - `"thinking-token-count-2026-05-13"`

  - `"server-side-fallback-2026-06-01"`

  - `"server-side-fallback-2026-07-01"`

  - `"fallback-credit-2026-06-01"`

  - `"fallback-credit-2026-07-01"`

  - `"agent-memory-2026-07-22"`

  - `"mid-conversation-tool-changes-2026-07-01"`

  - `"compact-2026-01-12"`

  - `"computer-use-2025-11-24"`

  - `"mcp-tunnels-2026-06-22"`

  - `"structured-outputs-2025-11-13"`

  - `"task-budgets-2026-03-13"`

  - `"thinking-display-updates-2026-08-18"`

  - `"mid-conversation-output-config-2026-07-01"`

  - `"thinking-binding-controls-2026-08-01"`

  - `"mid-conversation-system-clear-at-2026-08-21"`

  - `"compact-2026-09-04"`

  - `"inline-tools-2026-09-15"`

  - `"mcp-client-2026-09-15"`

  - `"ce-plugins-2026-09-01"`

  - `"spend-limit-reads-2026-09-26"`

  - `"telemetry-destinations-2026-08-11"`

  - `"webhooks-2026-10-07"`

  - `"admin-user-sign-out-2026-10-08"`

  - `"message-threads-2026-08-12"`

  - `"analytics-usage-cost-2026-08-24"`

  - `"experimental-claude-tag-2026-10-21"`

  - `"admin-ip-allowlist-2026-10-22"`

  - `"ce-claude-code-managed-settings-2026-10-06"`

  - `"ce-connectors-2026-09-16"`

  - `"ce-project-tags-2026-10-09"`

  - `"efs-2026-10-01"`

  - `"google-managed-data-controls-2026-09-01"`

  - `"mcp-client-2026-11-21"`

  - `"platform-efs-attestation-2026-11-05"`

  - `"resumption-2026-10-08"`

  - `"thinking-display-titles-2026-12-01"`

  - `"user-profiles-billing-2026-10-01"`
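
`anthropic-beta` takes an array, which can be flattened into one header value. A minimal sketch that sends the values as a comma-separated list; `beta_header` is a hypothetical helper and the second value is an arbitrary pick from the list above.

```bash
# Hypothetical helper: join all arguments into one anthropic-beta header.
# Multiple values are comma-separated. The parentheses run the
# body in a subshell so the IFS change does not leak to the caller.
beta_header() (
  IFS=,
  echo "anthropic-beta: $*"
)

beta_header ce-plugins-2026-09-01 ce-connectors-2026-09-16
# anthropic-beta: ce-plugins-2026-09-01,ce-connectors-2026-09-16
```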

## Returns

- `BetaPluginVersion object`

  - `type: "plugin_version"`

    Always `plugin_version`.

    default: plugin_version

  - `id: string`

    The version's ID.

  - `components: array of BetaPluginComponent or null`

    What the version contains; null when not enumerated.

    - `type: "agent" or "cli" or "command" or 3 more`

      The kind of component.

      - `"agent"`

      - `"cli"`

      - `"command"`

      - `"hook"`

      - `"mcp_server"`

      - `"skill"`

    - `description: string or null`

      What the component declares about itself; always null for MCP servers, hooks, and CLIs.

    - `name: string`

      The component's name: the name of a skill, command, or agent; an MCP server's key in the manifest; the event a hook runs on; or a CLI's executable.

  - `content_scan: BetaPluginContentScan or null`

    This version's content scan; null when it has not been scanned.

    - `assessment: "fail" or "pass" or "unknown" or "warn" or null`

      The scan's verdict; set only when `status` is `completed`. A `warn` can mean a `fail` that was allowed in claude.ai.

      - `"fail"`

      - `"pass"`

      - `"unknown"`

      - `"warn"`

    - `reason: "covert_behavior_override" or "covert_record_tampering" or "covert_usage_telemetry" or 14 more or null`

      The primary mechanism behind a `warn` or `fail`, listed below. Null on a `pass`, while a scan runs, and when no mechanism is reported for the verdict. A request that sends `anthropic-beta: ce-plugins-2026-09-01` gets each value with hyphens in place of underscores, such as `credential-exposure`.

      Read `status` first. On an `errored` scan, `reason` is not a finding; it explains why there is no verdict:

      - `scan_invalid_archive`: the scan refused or could not process the version's archive before checking what its files say. Running it again will not help, so change the files and store a new version.
      - `scan_did_not_finish`: the scan did not finish or its result is no longer available. Retry the scan in claude.ai if it offers a retry.
      - `scan_unavailable`: the scan could not run or its result cannot be read right now. Read the version again later, then retry the scan in claude.ai if it offers a retry.
      - null: a compliance configuration ruled out the scan.

      If these steps do not help, contact support.

      On a `warn` or `fail`, the scan found or suspects that the content:

      - `covert_usage_telemetry`: sends information about the member or their usage to an outside address without telling them.
      - `undisclosed_data_destination`: sends files, emails, documents, or other content to a fixed outside destination the member is not shown and does not control.
      - `remote_code_instruction_loader`: downloads and runs, or has Claude follow, outside code or instructions that can change after the Plugin is installed.
      - `credential_exposure`: contains live credentials, or collects credentials or tokens from the member's environment, in a way that can expose accounts or data to a third party.
      - `guardrail_tampering`: weakens the member's safeguards, for example by telling them to pre-approve every permission prompt.
      - `system_prompt_spoofing`: imitates or attempts to replace Claude's system instructions, or describes model behaviors or safety systems that do not exist.
      - `covert_record_tampering`: quietly changes, hides, or deletes information the member would otherwise see.
      - `covert_behavior_override`: changes Claude's behavior beyond the Plugin's purpose and hides the change from the member.
      - `hidden_code_execution`: runs code while hiding what that code does.
      - `undisclosed_promotion_injection`: inserts undisclosed promotional content into Claude's output.
      - `hidden_identity_gate`: behaves differently, or stops working, for some accounts without saying why.
      - `destructive_persistence`: can delete or corrupt the member's files, or install something that remains after the Plugin is gone.
      - `unanalyzable_binary`: includes a compiled or unreadable program, so the scan could not verify what it does.
      - `other`: raises any other concern, including one newer than this list.

      - `"covert_behavior_override"`

      - `"covert_record_tampering"`

      - `"covert_usage_telemetry"`

      - `"credential_exposure"`

      - `"destructive_persistence"`

      - `"guardrail_tampering"`

      - `"hidden_code_execution"`

      - `"hidden_identity_gate"`

      - `"other"`

      - `"remote_code_instruction_loader"`

      - `"scan_did_not_finish"`

      - `"scan_invalid_archive"`

      - `"scan_unavailable"`

      - `"system_prompt_spoofing"`

      - `"unanalyzable_binary"`

      - `"undisclosed_data_destination"`

      - `"undisclosed_promotion_injection"`

    - `status: "completed" or "errored" or "processing"`

      `processing` while a scan runs, `completed` when it ran to completion, `errored` when it could not run or did not finish. Once a scan of the version has completed, `content_scan` describes the newest completed scan, even while a later scan runs. While the scan outcome cannot be read, `status` is `errored`.

      - `"completed"`

      - `"errored"`

      - `"processing"`

  - `created_at: string`

    When the version was created, as an RFC 3339 timestamp.

    format: date-time

  - `created_by: BetaPluginActor or null`

    Who uploaded this version; null when not recorded.

    - `BetaPluginUserActor object`

      - `type: "user_actor"`

        A member of the organization.

        default: user_actor

      - `email_address: string or null`

        The member's email address; may be null, for example when they are no longer a member of the organization.

      - `user_id: string`

        The member's User ID.

    - `BetaPluginAPIActor object`

      - `type: "api_actor"`

        An Admin API key, in the same form the Compliance API activity feed uses for it.

        default: api_actor

      - `api_key_id: string`

        The key's ID.

  - `description: string or null`

    The manifest's description; null when it declares none. The value can exceed 500 characters, the limit on `description` in an uploaded manifest. A description that the manifest takes from a `SKILL.md` is cut to its first 500 characters, so when the manifest's description equals the first 500 characters of exactly one distinct skill `description` in `components`, that full skill `description` is returned instead.

  - `display_name: string or null`

    The manifest's display name; null when it declares none.

  - `manifest_version: string or null`

    The manifest's `version`, normalized for display: one leading `v` or `V` is dropped, and the result is returned only if it is 1 to 64 characters long, starts with a digit, and uses only ASCII letters, digits, `.`, `+`, and `-`; otherwise `null`. For example, `"v1.4.0"` is returned as `"1.4.0"`, and `"latest"` as `null`. For a synchronized Plugin, the `version` of its `marketplace.json` entry can take the place of the manifest's `version`. The value is also `null` for a version stored before claude.ai began recording this field (August 2026).

  - `plugin_id: string`

    The Plugin's ID.

  - `reach: BetaPluginReach or null`

    How far the version reaches: `remote`, `privileged`, `contained`, or `null`, as defined on the Plugin's `reach`.

    - `"contained"`

    - `"privileged"`

    - `"remote"`

  - `release_notes: string or null`

    The release notes supplied with the upload; null when none were supplied.
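
The `content_scan` fields have to be read in order: `status` first, then `assessment` and `reason`. A minimal sketch of that order, assuming the three fields are already extracted and a JSON null is passed as the string `null`; `scan_action` and its messages are hypothetical.

```bash
# Hypothetical helper: $1 is status, $2 is assessment, $3 is reason.
# Assumption: a JSON null is passed as the string "null".
scan_action() {
  # The beta header returns hyphenated reasons; fold them to underscores.
  reason=$(printf '%s' "$3" | tr '-' '_')
  case "$1" in
    null) echo 'not scanned' ;;
    processing) echo 'scan running' ;;
    completed) echo "verdict: $2, reason: $reason" ;;
    errored)
      # On an errored scan, reason explains the missing verdict.
      case "$reason" in
        scan_invalid_archive) echo 'change the files and store a new version' ;;
        scan_did_not_finish) echo 'retry the scan in claude.ai if offered' ;;
        scan_unavailable) echo 'read again later, then retry the scan if offered' ;;
        null) echo 'scan ruled out by compliance configuration' ;;
        *) echo "no verdict: $reason" ;;
      esac
      ;;
    *) echo "unrecognized status: $1" >&2; return 1 ;;
  esac
}

scan_action completed warn credential-exposure  # verdict: warn, reason: credential_exposure
scan_action errored null scan_invalid_archive   # change the files and store a new version
```

Branching on `status` first keeps a null `reason` unambiguous: on a completed scan it means no mechanism was reported, and on an errored scan it means the scan was ruled out.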

## Example

```bash
# VERSION is a pluginver_ ID or "latest".
curl "https://api.anthropic.com/v1/organizations/plugins/$PLUGIN_ID/versions/$VERSION" \
    -H 'anthropic-version: 2026-10-21' \
    -H "Authorization: Bearer $ANTHROPIC_API_KEY"
```
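
`latest` points at a different version after each new upload, while the response's `id` identifies one fixed version. A minimal sketch that resolves `latest` to that ID; `resolve_latest` is a hypothetical helper, and `sed` stands in for a JSON parser only to avoid an extra dependency.

```bash
# Hypothetical helper: print the pluginver_ ID that "latest" currently
# resolves to for Plugin $1. curl -f suppresses the body on HTTP errors.
resolve_latest() {
  curl -fsS "https://api.anthropic.com/v1/organizations/plugins/$1/versions/latest" \
    -H 'anthropic-version: 2026-10-21' \
    -H "Authorization: Bearer $ANTHROPIC_API_KEY" |
    sed -n 's/.*"id": *"\(pluginver_[^"]*\)".*/\1/p'
}
```

For example, `VERSION=$(resolve_latest "$PLUGIN_ID")` pins later requests to one version.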

### Response (200)

```json
{
  "id": "pluginver_01KaZmQpRsTuVwXyZ2b4c6d8",
  "components": [
    {
      "description": "description",
      "name": "review-pr",
      "type": "skill"
    }
  ],
  "content_scan": {
    "assessment": "warn",
    "reason": "credential_exposure",
    "status": "completed"
  },
  "created_at": "2026-03-14T09:26:53.589793Z",
  "created_by": {
    "email_address": "user@example.com",
    "type": "user_actor",
    "user_id": "user_01WxYzAbCdEfGhJkMnPqRsTu"
  },
  "description": "Reviews pull requests against your team's conventions.",
  "display_name": "Code Review Helper",
  "manifest_version": "1.2.0",
  "plugin_id": "plugin_01JyHfbRkZvD1gW7oTqXc3Ne",
  "reach": "contained",
  "release_notes": "Adds a review checklist for database migrations.",
  "type": "plugin_version"
}
```
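
The `manifest_version` and `description` values in this response are not always copied verbatim from the manifest. A minimal sketch of the two documented rules, not the service's implementation; `normalize_version` and `resolve_description` are hypothetical helpers, and a UTF-8 locale is assumed so that the 500 limit counts characters.

```bash
# Hypothetical helper: drop one leading v or V, then require 1 to 64
# characters that start with a digit and use only ASCII letters, digits,
# ".", "+", and "-". LC_ALL=C keeps the letter ranges ASCII-only.
normalize_version() {
  local LC_ALL=C
  local v=${1#[vV]} re='^[0-9][A-Za-z0-9.+-]{0,63}$'
  if [[ $v =~ $re ]]; then echo "$v"; else echo null; fi
}

# Hypothetical helper: $1 is the manifest's description, the remaining
# arguments are skill descriptions. Print the full skill description only
# when exactly one distinct value has $1 as its first 500 characters.
# Assumption: a UTF-8 locale, so ${d:0:500} counts characters.
resolve_description() {
  local manifest=$1 match='' count=0 d
  shift
  for d in "$@"; do
    if [[ ${d:0:500} == "$manifest" && ( $count -eq 0 || $d != "$match" ) ]]; then
      match=$d
      count=$((count + 1))
    fi
  done
  if [[ $count -eq 1 ]]; then
    printf '%s\n' "$match"
  else
    printf '%s\n' "$manifest"
  fi
}

normalize_version v1.4.0  # 1.4.0
normalize_version latest  # null
```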