---
title: Get Project Tag Key
url: https://platform.claude.com/docs/en/api/beta/organization/apps/project_tag_keys/retrieve
---

# Get Project Tag Key

**GET** `/v1/organizations/apps/project_tag_keys/{project_tag_key_id}`

Retrieve a single tag key by ID, whether it is active or archived.

**Accepted credentials:** an organization-level Admin API key with the `read:project_tags` scope.

The Admin API for project tags is in beta for eligible Claude Enterprise organizations. Every request must include the beta header `anthropic-beta: ce-project-tags-2026-10-09`; the SDKs and the `ant` CLI send it for you. The API returns `404` if the header is missing or if the organization doesn't have access to project tags. See [Before you begin](https://platform.claude.com/docs/en/manage-claude/project-tags?sdk=http#before-you-begin).
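
Because a `404` has more than one possible cause, it can help to rule out the missing header first. The following is a minimal sketch that always sends the beta header and reports the status code. The function name `check_tag_key_access` is hypothetical.

```bash
# Hypothetical helper: requests a tag key and prints a short diagnosis.
# Expects ANTHROPIC_API_KEY to hold an Admin API key with read:project_tags.
check_tag_key_access() {
  local key_id="$1"
  local code
  # -o /dev/null discards the body; -w prints only the HTTP status code.
  code=$(curl -s -o /dev/null -w '%{http_code}' \
    "https://api.anthropic.com/v1/organizations/apps/project_tag_keys/${key_id}" \
    -H 'anthropic-version: 2026-10-21' \
    -H 'anthropic-beta: ce-project-tags-2026-10-09' \
    -H "Authorization: Bearer ${ANTHROPIC_API_KEY}")
  case "$code" in
    200) echo "ok" ;;
    # The beta header was sent, so it is not the cause here.
    404) echo "not found: check organization access to project tags" ;;
    *)   echo "unexpected status: ${code}" ;;
  esac
}
```

Call it as `check_tag_key_access "$PROJECT_TAG_KEY_ID"`.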

## Path parameters

- `project_tag_key_id: string`

  ID of the tag key (prefixed `tkey_`).
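
Checking the prefix locally can catch a common mix-up, such as passing the key's name instead of its ID. This is a minimal sketch: `tag_key_url` and the ID `tkey_example` are hypothetical, and it checks only the documented prefix, not whether the ID exists.

```bash
# Hypothetical helper: prints the request URL, or fails if the prefix is wrong.
tag_key_url() {
  case "$1" in
    # "tkey_" followed by at least one more character.
    tkey_?*)
      printf 'https://api.anthropic.com/v1/organizations/apps/project_tag_keys/%s\n' "$1"
      ;;
    *)
      echo "expected an ID prefixed with tkey_, got: $1" >&2
      return 1
      ;;
  esac
}

# "tkey_example" is a hypothetical ID used only for illustration.
tag_key_url tkey_example
```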

## Headers

- `"anthropic-version": optional string`

  The version of the Claude API you want to use.

  For details and the version history, see [API versioning](https://platform.claude.com/docs/en/api/versioning?sdk=http).

- `"anthropic-beta": array of AnthropicBeta`

  This endpoint is in beta: requests must send `ce-project-tags-2026-10-09` in this header.

  - `string`

  - `"computer-use-2024-10-22"`

  - `"computer-use-2025-01-24"`

  - `"output-128k-2025-02-19"`

  - `"mcp-client-2025-04-04"`

  - `"mcp-client-2025-11-20"`

  - `"dev-full-thinking-2025-05-14"`

  - `"interleaved-thinking-2025-05-14"`

  - `"code-execution-2025-05-22"`

  - `"context-1m-2025-08-07"`

  - `"context-management-2025-06-27"`

  - `"model-context-window-exceeded-2025-08-26"`

  - `"fast-mode-2026-02-01"`

  - `"output-300k-2026-03-24"`

  - `"user-profiles-2026-03-24"`

  - `"user-profiles-2026-08-18"`

  - `"user-profiles-2026-09-04"`

  - `"advisor-tool-2026-03-01"`

  - `"managed-agents-2026-04-01"`

  - `"dreaming-2026-04-21"`

  - `"thinking-token-count-2026-05-13"`

  - `"server-side-fallback-2026-06-01"`

  - `"server-side-fallback-2026-07-01"`

  - `"fallback-credit-2026-06-01"`

  - `"fallback-credit-2026-07-01"`

  - `"agent-memory-2026-07-22"`

  - `"mid-conversation-tool-changes-2026-07-01"`

  - `"compact-2026-01-12"`

  - `"computer-use-2025-11-24"`

  - `"mcp-tunnels-2026-06-22"`

  - `"structured-outputs-2025-11-13"`

  - `"task-budgets-2026-03-13"`

  - `"thinking-display-updates-2026-08-18"`

  - `"mid-conversation-output-config-2026-07-01"`

  - `"thinking-binding-controls-2026-08-01"`

  - `"mid-conversation-system-clear-at-2026-08-21"`

  - `"compact-2026-09-04"`

  - `"inline-tools-2026-09-15"`

  - `"mcp-client-2026-09-15"`

  - `"ce-plugins-2026-09-01"`

  - `"spend-limit-reads-2026-09-26"`

  - `"telemetry-destinations-2026-08-11"`

  - `"webhooks-2026-10-07"`

  - `"admin-user-sign-out-2026-10-08"`

  - `"message-threads-2026-08-12"`

  - `"analytics-usage-cost-2026-08-24"`

  - `"experimental-claude-tag-2026-10-21"`

  - `"admin-ip-allowlist-2026-10-22"`

  - `"ce-claude-code-managed-settings-2026-10-06"`

  - `"ce-connectors-2026-09-16"`

  - `"ce-project-tags-2026-10-09"`

  - `"efs-2026-10-01"`

  - `"google-managed-data-controls-2026-09-01"`

  - `"mcp-client-2026-11-21"`

  - `"platform-efs-attestation-2026-11-05"`

  - `"resumption-2026-10-08"`

  - `"thinking-display-titles-2026-12-01"`

  - `"user-profiles-billing-2026-10-01"`
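
The header is typed as an array, so other beta names can be sent alongside the required one. The following is a minimal sketch, assuming multiple values are joined with commas in a single header line. The helper name `beta_header` is hypothetical.

```bash
# Hypothetical helper: builds the anthropic-beta header line.
# Assumption: multiple beta names are sent as one comma-separated value.
beta_header() {
  # Start with the value this endpoint requires.
  local value='ce-project-tags-2026-10-09'
  local name
  for name in "$@"; do
    case ",${value}," in
      *",${name},"*) ;;                   # already present, skip it
      *) value="${value},${name}" ;;      # append the new name
    esac
  done
  printf 'anthropic-beta: %s\n' "$value"
}

beta_header ce-plugins-2026-09-01
# anthropic-beta: ce-project-tags-2026-10-09,ce-plugins-2026-09-01
```

Pass the result to curl with `-H "$(beta_header)"`. Seeding the value with the required name means a caller cannot drop it by accident.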

## Returns

- `BetaProjectTagKey object`

  A tag key that the organization defined in claude.ai.

  - `type: "project_tag_key"`

    Object type. Always `project_tag_key`.

    default: project_tag_key

  - `id: string`

    ID of the tag key (prefixed `tkey_`).

  - `allow_any_value: boolean`

    Whether a project can be given a value that is not on the key's list of values. If `true`, the project can be given any valid value except the archived values on that list. If `false`, it can be given only the active values on that list.

  - `allow_on_chats_and_sessions: boolean`

    Whether the tag key is also allowed on chats and sessions. Always `false` while the key is archived.

  - `archived_at: string or null`

    RFC 3339 datetime at which the tag key was archived, or `null` while it is active.

    format: date-time

  - `created_at: string`

    RFC 3339 datetime at which the tag key was created.

    format: date-time

  - `key: string`

    The key's name, as it appears in a project's `tags`.
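
The `allow_any_value` rule can be sketched as a small decision function. The name `value_decision` and the status labels `active`, `archived`, and `unlisted` are hypothetical. The sketch assumes you already know the value's status (this object does not include the key's list of values) and that the value is otherwise valid.

```bash
# Hypothetical helper: applies the allow_any_value rule to one candidate value.
#   $1: allow_any_value ("true" or "false")
#   $2: value status, one of the illustrative labels active|archived|unlisted
# Assumption: the value has already passed any other validity checks.
value_decision() {
  case "$1:$2" in
    *:active)      echo "allowed" ;;   # active listed values are allowed either way
    *:archived)    echo "rejected" ;;  # archived listed values are rejected either way
    true:unlisted) echo "allowed" ;;   # off-list values need allow_any_value=true
    *)             echo "rejected" ;;
  esac
}

value_decision true unlisted    # allowed
value_decision false unlisted   # rejected
```

The flag only changes the outcome for values that are not on the list.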

## Errors

In addition to the errors listed here, any method can return the general [HTTP errors](https://platform.claude.com/docs/en/api/errors?sdk=http).

Each code below appears as the value of `error.details.error_code` in the response body.

- `cmek_key_disabled` (HTTP status 400)

  The workspace's customer-managed encryption key is disabled or revoked. Re-enable the key, then retry.

- `sandbox_egress_restricted` (HTTP status 403)

  The request came from a Claude sandbox with restricted network access, and such sandboxes cannot call this endpoint. Send the request from outside the sandbox, or from a sandbox with unrestricted network access.
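
Both errors need a change on your side before a retry can succeed, so a client may want to surface the remedy instead of retrying automatically. This minimal sketch maps each code to its next step; the helper name `next_step_for_error` is hypothetical.

```bash
# Hypothetical helper: maps error.details.error_code to a suggested next step.
next_step_for_error() {
  case "$1" in
    cmek_key_disabled)
      echo "re-enable the customer-managed encryption key, then retry" ;;
    sandbox_egress_restricted)
      echo "resend from outside the sandbox or from an unrestricted sandbox" ;;
    *)
      # Empty or unrecognized code: fall back to the general HTTP errors.
      echo "see the general HTTP errors" ;;
  esac
}

next_step_for_error cmek_key_disabled
```

Assuming `jq` is installed and the response body is saved in a (hypothetical) `body.json`, you can extract the code with `jq -r '.error.details.error_code // empty' body.json`.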

## Example

```bash
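# ANTHROPIC_API_KEY: an Admin API key with the read:project_tags scope
# PROJECT_TAG_KEY_ID: the tag key ID, prefixed tkey_
curl "https://api.anthropic.com/v1/organizations/apps/project_tag_keys/$PROJECT_TAG_KEY_ID" \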
    -H 'anthropic-version: 2026-10-21' \
    -H 'anthropic-beta: ce-project-tags-2026-10-09' \
    -H "Authorization: Bearer $ANTHROPIC_API_KEY"
```

### Response (200)

```json
{
  "id": "id",
  "allow_any_value": true,
  "allow_on_chats_and_sessions": true,
  "archived_at": "2019-12-27T18:11:19.117Z",
  "created_at": "2019-12-27T18:11:19.117Z",
  "key": "key",
  "type": "project_tag_key"
}
```
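
The endpoint returns archived keys too, so a `200` alone does not tell you whether the key is active; `archived_at` does. The following is a minimal sketch, assuming `jq` is installed. The helper name `describe_tag_key` is hypothetical.

```bash
# Hypothetical helper: reads a tag key object on stdin and prints its state.
# Assumption: jq is available on PATH.
describe_tag_key() {
  # archived_at is null while the key is active.
  jq -r 'if .archived_at == null
         then "\(.key): active"
         else "\(.key): archived at \(.archived_at)"
         end'
}
```

Pipe the output of the curl request into it by appending `| describe_tag_key`.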