---
title: Get Project Tags
url: https://platform.claude.com/docs/en/api/beta/organization/apps/projects/tags/retrieve
---

# Get Project Tags

**GET** `/v1/organizations/apps/projects/{claude_project_id}/tags`

Retrieve a project's tags.

Not every project can have tags. See [Which projects can have tags](https://platform.claude.com/docs/en/manage-claude/project-tags?sdk=http#which-projects-can-have-tags).

**Accepted credentials:** an organization-level Admin API key with the `read:project_tags` scope.

The Admin API for project tags is in beta for eligible Claude Enterprise organizations. Every request must include the beta header `anthropic-beta: ce-project-tags-2026-10-09`; the SDKs and the `ant` CLI send it for you. The API returns `404` if the header is missing or if your organization doesn't have access to project tags. See [Before you begin](https://platform.claude.com/docs/en/manage-claude/project-tags?sdk=http#before-you-begin).
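
Because a `404` here can mean missing access, a script may want to handle it separately from other failures. The following is a minimal sketch, assuming `ANTHROPIC_API_KEY` holds an Admin API key with the `read:project_tags` scope. The function name `get_project_tags` and its exit codes are hypothetical.

```bash
# get_project_tags is a hypothetical helper; its exit codes are illustrative.
# Assumption: ANTHROPIC_API_KEY is an Admin API key with read:project_tags.
get_project_tags() {
  local project_id=$1 response http_status body

  # -w appends the HTTP status code as a final line after the response body.
  response=$(curl -sS -w '\n%{http_code}' \
    "https://api.anthropic.com/v1/organizations/apps/projects/${project_id}/tags" \
    -H 'anthropic-version: 2026-10-21' \
    -H 'anthropic-beta: ce-project-tags-2026-10-09' \
    -H "Authorization: Bearer ${ANTHROPIC_API_KEY}") || return 1

  http_status=${response##*$'\n'}  # the last line
  body=${response%$'\n'*}          # everything before the last line

  case $http_status in
    200) printf '%s\n' "$body" ;;
    404)
      # The beta header is always sent above, so point at other causes.
      echo "404: check project tags access" >&2
      return 2 ;;
    *)
      printf 'HTTP %s: %s\n' "$http_status" "$body" >&2
      return 1 ;;
  esac
}
```

Call it as `get_project_tags "$CLAUDE_PROJECT_ID"`. Only the response body goes to standard output, so the result can be piped to another tool.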

## Path parameters

- `claude_project_id: string`

  ID of the project. Treat it as an opaque string. The project tags endpoints don't list projects; to get the ID, see [Find a project's ID](https://platform.claude.com/docs/en/manage-claude/project-tags?sdk=http#find-a-projects-id).
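
Treating the ID as opaque means not relying on its format, so one cautious approach is to percent-encode it before placing it in the path. This sketch shows one way to do that; `tags_url` is a hypothetical helper, and the sample IDs are made up rather than real ID formats.

```bash
# tags_url is a hypothetical helper that builds the request URL.
# It percent-encodes every byte outside the RFC 3986 unreserved set.
tags_url() {
  local LC_ALL=C                 # iterate over bytes, not multibyte characters
  local id=$1 encoded='' char code i
  for (( i = 0; i < ${#id}; i++ )); do
    char=${id:i:1}
    case $char in
      [A-Za-z0-9._~-]) encoded+=$char ;;
      *)
        printf -v code '%d' "'$char"                   # byte value
        printf -v char '%%%02X' "$(( code & 255 ))"    # for example, / becomes %2F
        encoded+=$char ;;
    esac
  done
  printf 'https://api.anthropic.com/v1/organizations/apps/projects/%s/tags\n' "$encoded"
}

# Hypothetical ID, chosen only to show the encoding.
tags_url 'a/b c'
# https://api.anthropic.com/v1/organizations/apps/projects/a%2Fb%20c/tags
```

An ID made only of letters, digits, `-`, `_`, `.`, and `~` passes through unchanged.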

## Headers

- `"anthropic-version": optional string`

  The version of the Claude API you want to use.

  Read more about [versioning and the version history](https://platform.claude.com/docs/en/api/versioning?sdk=http).

- `"anthropic-beta": array of AnthropicBeta`

  This endpoint is in beta: requests must send `ce-project-tags-2026-10-09` in this header.

  - `string`

  - `"computer-use-2024-10-22"`

  - `"computer-use-2025-01-24"`

  - `"output-128k-2025-02-19"`

  - `"mcp-client-2025-04-04"`

  - `"mcp-client-2025-11-20"`

  - `"dev-full-thinking-2025-05-14"`

  - `"interleaved-thinking-2025-05-14"`

  - `"code-execution-2025-05-22"`

  - `"context-1m-2025-08-07"`

  - `"context-management-2025-06-27"`

  - `"model-context-window-exceeded-2025-08-26"`

  - `"fast-mode-2026-02-01"`

  - `"output-300k-2026-03-24"`

  - `"user-profiles-2026-03-24"`

  - `"user-profiles-2026-08-18"`

  - `"user-profiles-2026-09-04"`

  - `"advisor-tool-2026-03-01"`

  - `"managed-agents-2026-04-01"`

  - `"dreaming-2026-04-21"`

  - `"thinking-token-count-2026-05-13"`

  - `"server-side-fallback-2026-06-01"`

  - `"server-side-fallback-2026-07-01"`

  - `"fallback-credit-2026-06-01"`

  - `"fallback-credit-2026-07-01"`

  - `"agent-memory-2026-07-22"`

  - `"mid-conversation-tool-changes-2026-07-01"`

  - `"compact-2026-01-12"`

  - `"computer-use-2025-11-24"`

  - `"mcp-tunnels-2026-06-22"`

  - `"structured-outputs-2025-11-13"`

  - `"task-budgets-2026-03-13"`

  - `"thinking-display-updates-2026-08-18"`

  - `"mid-conversation-output-config-2026-07-01"`

  - `"thinking-binding-controls-2026-08-01"`

  - `"mid-conversation-system-clear-at-2026-08-21"`

  - `"compact-2026-09-04"`

  - `"inline-tools-2026-09-15"`

  - `"mcp-client-2026-09-15"`

  - `"ce-plugins-2026-09-01"`

  - `"spend-limit-reads-2026-09-26"`

  - `"telemetry-destinations-2026-08-11"`

  - `"webhooks-2026-10-07"`

  - `"admin-user-sign-out-2026-10-08"`

  - `"message-threads-2026-08-12"`

  - `"analytics-usage-cost-2026-08-24"`

  - `"experimental-claude-tag-2026-10-21"`

  - `"admin-ip-allowlist-2026-10-22"`

  - `"ce-claude-code-managed-settings-2026-10-06"`

  - `"ce-connectors-2026-09-16"`

  - `"ce-project-tags-2026-10-09"`

  - `"efs-2026-10-01"`

  - `"google-managed-data-controls-2026-09-01"`

  - `"mcp-client-2026-11-21"`

  - `"platform-efs-attestation-2026-11-05"`

  - `"resumption-2026-10-08"`

  - `"thinking-display-titles-2026-12-01"`

  - `"user-profiles-billing-2026-10-01"`
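
Since `anthropic-beta` is an array, a request can carry more than one value. The sketch below assumes the values are sent as one comma-separated header and always puts the required project tags beta first. The helper name `beta_header` is hypothetical, and the extra beta in the example is only for illustration.

```bash
# beta_header is a hypothetical helper.
# Assumption: multiple betas are joined with commas in a single header.
beta_header() {
  local IFS=,   # "${betas[*]}" joins the array elements with this character
  local betas=(ce-project-tags-2026-10-09 "$@")
  printf 'anthropic-beta: %s\n' "${betas[*]}"
}

beta_header
# anthropic-beta: ce-project-tags-2026-10-09
beta_header ce-plugins-2026-09-01
# anthropic-beta: ce-project-tags-2026-10-09,ce-plugins-2026-09-01
```

Pass the result to curl with `-H "$(beta_header)"`.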

## Returns

- `BetaProjectTags object`

  A project's tags.

  - `type: "project_tags"`

    Object type. Always `project_tags`.

    default: `project_tags`

  - `claude_project_id: string`

    The project's ID. Treat it as an opaque string.

  - `tags: map[string]`

    The project's tags. Each property name is a tag key's `key`, and each property value is the project's value for that key. Archived keys are included. Keys that have no value for this project are omitted, so the object is empty when the project has no tags.
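
Because a key with no value is absent from `tags`, a caller that reads a specific key needs a fallback. This is a minimal sketch, assuming `jq` is installed. The helpers `tag_value` and `list_tags`, the tag keys `team` and `region`, and the sample values are hypothetical.

```bash
# Assumption: jq is installed. Both helpers read a response body on stdin.

# tag_value (hypothetical) prints the value of key $1, or $2 if the key is absent.
tag_value() {
  jq -r --arg key "$1" --arg fallback "$2" '.tags[$key] // $fallback'
}

# list_tags (hypothetical) prints one key=value line per tag, or nothing if there are none.
list_tags() {
  jq -r '.tags | to_entries[] | "\(.key)=\(.value)"'
}

# Hypothetical response body with a single tag.
sample='{"claude_project_id":"example","tags":{"team":"research"},"type":"project_tags"}'

# Usage:
#   tag_value team unset   <<< "$sample"   # prints research
#   tag_value region unset <<< "$sample"   # prints unset
#   list_tags              <<< "$sample"   # prints team=research
```

Passing the key with `--arg` avoids quoting problems when it contains spaces or punctuation.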

## Errors

In addition to the errors listed here, this endpoint can return any of the general [HTTP errors](https://platform.claude.com/docs/en/api/errors?sdk=http).

Each code below is the value of `error.details.error_code` in the response body.

- `cmek_key_disabled` (HTTP status 400)

  The workspace's customer-managed encryption key is disabled or revoked. Re-enable the key, then retry.

- `sandbox_egress_restricted` (HTTP status 403)

  The request came from a Claude sandbox with restricted network access, and such sandboxes can't make this request. Send it from outside the sandbox, or from a sandbox with unrestricted network access.
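
Both errors need a change on your side before a retry can succeed, so a script can branch on the code instead of retrying blindly. The sketch below assumes `jq` is installed and that general HTTP errors may omit `error.details.error_code`. The helper names `error_code` and `next_step` and the messages are hypothetical.

```bash
# error_code (hypothetical) reads a response body on stdin and prints
# error.details.error_code. Assumption: jq is installed, and the field may be
# missing, in which case nothing is printed.
error_code() {
  jq -r '.error.details.error_code // empty'
}

# next_step (hypothetical) maps an error code to a suggested action.
next_step() {
  case $1 in
    cmek_key_disabled)
      echo 'Re-enable the encryption key, then retry.' ;;
    sandbox_egress_restricted)
      echo 'Resend from outside the restricted sandbox.' ;;
    *)
      echo 'See the general HTTP errors.' ;;
  esac
}

next_step cmek_key_disabled
# Re-enable the encryption key, then retry.
```

With an error response saved in a variable such as `body`, combine the two as `next_step "$(error_code <<< "$body")"`.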

## Example

```bash
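# ANTHROPIC_API_KEY must be an organization-level Admin API key with the read:project_tags scope.
curl "https://api.anthropic.com/v1/organizations/apps/projects/$CLAUDE_PROJECT_ID/tags" \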
    -H 'anthropic-version: 2026-10-21' \
    -H 'anthropic-beta: ce-project-tags-2026-10-09' \
    -H "Authorization: Bearer $ANTHROPIC_API_KEY"
```

### Response (200)

```json
{
  "claude_project_id": "claude_project_id",
  "tags": {
    "foo": "string"
  },
  "type": "project_tags"
}
```