---
title: Get Project Usage
url: https://platform.claude.com/docs/en/api/beta/organization/analytics/projects/list
---

# Get Project Usage

**GET** `/v1/organizations/analytics/projects`

Get per-project activity for a given day or date range, with cursor-based pagination.

Returns activity metrics for each project in the new projects experience,
sorted by project ID. Classic projects are reported by
`/apps/chat/projects` instead. Use `group_by[]` to break projects out per
member or per RBAC group, and `filter[]` to scope results; the parameter
descriptions list the supported dimensions. Available to organizations on
a Claude Enterprise plan. Requires an API key with the `read:analytics`
scope.
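
As a minimal sketch of `group_by[]` and `filter[]` together, the function below requests one day of activity broken out per member and scoped to one RBAC group. The name `projects_by_member` and its arguments are hypothetical, and it assumes the two parameters can be combined in one request. The URL and headers are copied from this page's example request.

```bash
# Hypothetical helper (not part of any SDK): one day of project activity,
# grouped by member and filtered to a single RBAC group.
# Assumption: group_by[] and filter[] may be sent in the same request.
projects_by_member() {
  day="$1"       # UTC date, YYYY-MM-DD
  group_id="$2"  # tagged id (rbac_group_...) or bare group UUID

  # --get moves the --data-urlencode pairs into the query string;
  # --globoff keeps curl from treating [] as a URL pattern.
  curl --silent --show-error --get --globoff \
    https://api.anthropic.com/v1/organizations/analytics/projects \
    -H 'anthropic-version: 2026-10-21' \
    -H "Authorization: Bearer $ANTHROPIC_API_KEY" \
    --data-urlencode "date=$day" \
    --data-urlencode 'group_by[]=user_id' \
    --data-urlencode "filter[]=rbac_group_id:$group_id"
}
```

Call it as `projects_by_member 2026-03-02 "$GROUP_ID"`, where the date and `GROUP_ID` are placeholders. It sends neither `order` nor `order_by`, because a grouped request returns 400 if it sends `order_by=project_id` or sends `order` alone.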

## Query parameters

- `date: optional string`

  UTC date in YYYY-MM-DD format. The day to get project activity for. Data is typically available with a 1-day lag (varies by query; the error for a too-recent date names the latest available day) and may be revised by a few percent over the following days. No earlier than 2026-01-01.

  format: date

- `ending_date: optional string`

  UTC date in YYYY-MM-DD format. End of the date range (exclusive); only valid with `starting_date`. Data is typically available with a 1-day lag (varies by query; the error for a too-recent date names the latest available day), so this can be at most today. When omitted, it defaults to today, resolved once when the first page is served and reused for the rest of the pagination sequence. At most 366 days after `starting_date`.

  format: date

- `"filter[]": optional array of string`

  Filters as `dimension:value`, e.g. `filter[]=rbac_group_id:{id}`. Repeat the parameter to combine filters: values within one dimension are combined with OR, and different dimensions are combined with AND. Supported dimensions on this endpoint: `project_id`, `rbac_group_id`, `user_id`. Value forms: `project_id` takes a tagged project id (`chan_...`); `rbac_group_id` takes the tagged id (`rbac_group_...`, as emitted in responses and by the spend-limits API) or a bare group UUID, and matches users who held the group at any point during each covered UTC day (time-of-usage attribution); `user_id` takes a tagged user id (`user_...`), as emitted in responses. An unsupported dimension returns 400. At most 100 entries.

  maxItems: 100

- `"group_by[]": optional array of BetaAnalyticsSessionProjectGroupBy`

  Dimensions to break results out by (e.g. `group_by[]=user_id`). Supported on this endpoint: `rbac_group_id`, `user_id`. Grouped rows carry the requested dimension values as additional fields and paginate like ungrouped responses via `next_page`; an unsupported dimension returns 400. `rbac_group_id` attributes a user to every group they held at any point during each covered UTC day, so grouped rows are not an exclusive partition and can sum above org-level totals. At most 100 entries.

  maxItems: 100

  - `"rbac_group_id"`

  - `"user_id"`

- `limit: optional number`

  Number of results per page (1-1000, default 100).

  minimum: 1, maximum: 1000

- `order: optional BetaAnalyticsOrder`

  Sort direction: `asc` or `desc`. Applies to `order_by`, or to the endpoint's default sort field when `order_by` is omitted. Defaults to `asc` for the default sort field and to `desc` when `order_by` names a metric (a top-N ranking).

  - `"asc"`

  - `"desc"`

- `order_by: optional string`

  Sort field. Supported on this endpoint: `project_id`, `attributed_list_price`, `estimated_overage_spend`. An unsupported value returns 400. The default is `project_id`. If the request also has `group_by[]` or a filter on `rbac_group_id` or `user_id`, sending `order_by=project_id` explicitly, or sending `order` without `order_by`, returns 400. `attributed_list_price` and `estimated_overage_spend` can be used only with `starting_date`.

- `page: optional string`

  Opaque cursor from a previous response's `next_page` field.

- `starting_date: optional string`

  UTC date in YYYY-MM-DD format. Start of a date range (inclusive). Enables rollup mode, which returns one row per entity aggregated over the whole range. Addable counters are summed across days, and a distinct count is never summed where summing could double-count. Each field's own description says what its range value is: recomputed exactly over the window, approximate with typical error under 2%, null, or (for the creation-event counts, whose per-day values cannot overlap) a per-day sum that is itself exact. Use either `date` or `starting_date`, not both. Data is typically available with a 1-day lag (varies by query; the error for a too-recent date names the latest available day) and may be revised by a few percent over the following days. No earlier than 2026-01-01.

  format: date
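
The range, sort, and filter parameters above can be combined into a top-N ranking. The sketch below shows one way to do that; the function name `top_projects`, its argument order, and the local metric check are hypothetical conveniences rather than part of the API.

```bash
# Hypothetical helper: top N projects by a spend metric over [start, end).
# Usage: top_projects START END METRIC N [dimension:value ...]
top_projects() {
  start="$1"   # inclusive, YYYY-MM-DD
  end="$2"     # exclusive, YYYY-MM-DD
  metric="$3"
  n="$4"       # 1-1000
  shift 4

  # Local check: accept only the two metric sort fields listed above.
  case "$metric" in
    attributed_list_price|estimated_overage_spend) ;;
    *) echo "unsupported metric: $metric" >&2; return 2 ;;
  esac

  # Turn each remaining argument into its own repeated filter[] parameter.
  for f in "$@"; do
    set -- "$@" --data-urlencode "filter[]=$f"
    shift
  done

  # No order parameter: it defaults to desc when order_by names a metric.
  curl --silent --show-error --get --globoff \
    https://api.anthropic.com/v1/organizations/analytics/projects \
    -H 'anthropic-version: 2026-10-21' \
    -H "Authorization: Bearer $ANTHROPIC_API_KEY" \
    --data-urlencode "starting_date=$start" \
    --data-urlencode "ending_date=$end" \
    --data-urlencode "order_by=$metric" \
    --data-urlencode "limit=$n" \
    "$@"
}
```

Because `ending_date` is exclusive, `top_projects 2026-03-01 2026-04-01 attributed_list_price 10` covers all of March 2026. Appending `user_id:A user_id:B rbac_group_id:G` (placeholder ids) selects rows matching (user A OR user B) AND group G.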

## Headers

- `"anthropic-version": optional string`

  The version of the Claude API you want to use.

  Read more about [versioning and our version history](https://platform.claude.com/docs/en/api/versioning?sdk=http).

## Returns

- `data: array of BetaAnalyticsSessionProjectActivity`

  - `attributed_list_price: string or null`

    List-price (rate-card) value of the requests made by sessions in this project, as a decimal string in the minor unit of `currency`. The value is undiscounted and does not reconcile with billed spend. Null under the same conditions as `estimated_overage_spend`.

  - `created_at: string or null`

    Project creation timestamp in RFC 3339 format. Null if no creation was recorded.

    format: date-time

  - `created_by: BetaAnalyticsProjectCreatorActor or null`

    User who created the project. Null if no creation was recorded, or if the creator's account no longer exists.

    - `type: "user_actor"`

      Actor type. Always `user_actor`.

      default: user_actor

    - `email_address: string`

      Email address of the user.

    - `user_id: string`

      Tagged user identifier (e.g. `user_...`).

  - `currency: string or null`

    Currency for this row's monetary fields (`estimated_overage_spend` and `attributed_list_price`), as an uppercase ISO 4217 code. Always `USD` when either amount is populated; null whenever both amounts are null.

  - `distinct_session_count: number or null`

    Number of sessions (the project chat or a thread) that made at least one request to Claude. A failed or cancelled request counts only if its list price is above zero. Null on aggregated rows where a distinct count cannot be computed.

  - `distinct_user_count: number`

    Number of distinct users with activity in the project on the requested day or, in date-range mode, over the requested window. The range value is recomputed as an exact distinct count over the window, never a sum of per-day values. A user has activity if they sent a message, or if a session or routine they started made a request to Claude. A failed or cancelled request counts only if its list price is above zero.

  - `estimated_overage_spend: string or null`

    Estimated overage spend attributed to this project, as a decimal string in the minor unit of `currency` (cents for USD). Each member's daily post-discount, pre-credit metered overage spend on each product these sessions billed under is allocated across that member's projects, in proportion to the list price of the requests their sessions made in each project. Usage outside a project is not represented. This is an estimate, not a billing number. Null when spend reporting is not enabled for this organization or spend data is temporarily unavailable. Date-range rollup mode returns the sum over the window.

  - `message_count: number`

    Number of messages users sent in the project on the requested day.

  - `project_id: string`

    Tagged project identifier (e.g. `chan_...`).

  - `project_name: string or null`

    Name a member gave the project. Null when there is no name to show: the project has no name, is private, is deleted, or cannot be resolved.

  - `project_status: BetaAnalyticsSessionProjectStatus or null`

    Current state of the project, not its state on the requested day: `active` or `archived`. Null when the project is deleted or cannot be resolved. More values may be added.

    - `"active"`

    - `"archived"`

  - `product: optional string or null`

    Product the project's usage bills under for its whole life, set when the project is created: `claude_code` or `chat_cowork_unified` (Chat and Cowork unified). Omitted when the product is not known. More values may be added. Not a `group_by[]` or `filter[]` dimension here.

  - `rbac_group_id: optional string or null`

    Tagged RBAC group identifier (`rbac_group_...`), matching the spend-limits API spelling. Present only when the request grouped by `rbac_group_id`.

  - `rbac_group_name: optional string or null`

    Resolved RBAC group display name, alongside `rbac_group_id` when name resolution is available. Null if the group has been deleted or its name could not be resolved; `rbac_group_id` remains the stable key.

  - `user_id: optional string or null`

    Tagged user identifier (e.g. `user_...`). Present only when the request grouped by `user_id`.

- `next_page: string or null`

  Opaque cursor for the next page, or null if there are no more results.
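
The proportional split behind `estimated_overage_spend` can be illustrated for one member, one day, and one product. This is a sketch of the field description, not the service's implementation: `allocate_overage`, the project ids, and the amounts are hypothetical.

```bash
# Hypothetical helper: split one member's daily overage (in cents) across
# projects in proportion to list price.
# stdin: one "project_id list_price" pair per line.
allocate_overage() {
  awk -v overage="$1" '
    { id[NR] = $1; price[NR] = $2; total += $2 }
    END {
      if (total == 0) exit  # nothing to allocate against
      for (i = 1; i <= NR; i++)
        printf "%s %.2f\n", id[i], overage * price[i] / total
    }'
}

# Made-up figures: 200 cents of overage, list prices in a 3:1 ratio.
printf '%s\n' 'chan_example_a 300' 'chan_example_b 100' | allocate_overage 200
# chan_example_a 150.00
# chan_example_b 50.00
```

A project's reported value would be the sum of such shares over members and (in rollup mode) days.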

## Example

```bash
curl https://api.anthropic.com/v1/organizations/analytics/projects \
    -H 'anthropic-version: 2026-10-21' \
    -H "Authorization: Bearer $ANTHROPIC_API_KEY"
```
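
The request above returns a single page. A minimal pagination sketch follows: it passes each `next_page` value back as `page` until the cursor is null. The name `fetch_all_pages` is hypothetical.

```bash
# Hypothetical helper: print the JSON body of every page for one day.
fetch_all_pages() {
  day="$1"  # UTC date, YYYY-MM-DD
  cursor=""
  while :; do
    set -- --data-urlencode "date=$day" --data-urlencode 'limit=1000'
    if [ -n "$cursor" ]; then
      set -- "$@" --data-urlencode "page=$cursor"
    fi

    # --fail makes curl exit non-zero on HTTP errors such as 400.
    body=$(curl --silent --show-error --fail --get \
      https://api.anthropic.com/v1/organizations/analytics/projects \
      -H 'anthropic-version: 2026-10-21' \
      -H "Authorization: Bearer $ANTHROPIC_API_KEY" \
      "$@") || return 1
    printf '%s\n' "$body"

    # "next_page": null yields an empty string.
    cursor=$(printf '%s\n' "$body" |
      jq -r '.next_page // empty')
    [ -n "$cursor" ] || break
  done
}
```

The sketch reads the cursor with `jq -r '.next_page // empty'`, so `jq` must be installed.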

### Response (200)

```json
{
  "data": [
    {
      "attributed_list_price": "attributed_list_price",
      "created_at": "2019-12-27T18:11:19.117Z",
      "created_by": {
        "email_address": "email_address",
        "type": "user_actor",
        "user_id": "user_id"
      },
      "currency": "currency",
      "distinct_session_count": 0,
      "distinct_user_count": 0,
      "estimated_overage_spend": "estimated_overage_spend",
      "message_count": 0,
      "project_id": "project_id",
      "project_name": "project_name",
      "project_status": "active",
      "product": "product",
      "rbac_group_id": "rbac_group_id",
      "rbac_group_name": "rbac_group_name",
      "user_id": "user_id"
    }
  ],
  "next_page": "next_page"
}
```
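
The monetary values in this response are placeholders; real ones are decimal strings in the minor unit of `currency` (cents for USD) or null. A small display sketch follows, assuming USD and that a JSON null reaches the shell as the text `null` or an empty string. The name `cents_to_usd` and the sample amount are hypothetical.

```bash
# Hypothetical helper: format a minor-unit (cents) string as US dollars.
# Assumption: a JSON null arrives as "null" or as an empty string.
cents_to_usd() {
  case "$1" in
    ''|null) echo 'n/a' ;;  # spend unavailable, which is not the same as zero
    *) awk -v cents="$1" 'BEGIN { printf "$%.2f\n", cents / 100 }' ;;
  esac
}

cents_to_usd 12345  # $123.45
cents_to_usd null   # n/a
```

`awk` uses floating point, so this is suited to display only; sum amounts with a decimal type if exact totals matter.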