---
title: Get Queue Statistics
url: https://platform.claude.com/docs/en/api/beta/environments/work/stats
---

# Get Queue Statistics

**GET** `/v1/environments/{environment_id}/work/stats`

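Get statistics about an environment's work queue: the number of waiting and pending work items, the timestamp of the oldest item, and the number of workers that polled recently.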

## Path parameters

- `environment_id: string`

  The ID of the environment whose work queue statistics you want.

## Headers

- `"anthropic-version": optional string`

  The version of the Claude API you want to use.

  Read more about [versioning and our version history](https://platform.claude.com/docs/en/api/versioning?sdk=http).

- `"anthropic-beta": optional array of AnthropicBeta`

  Optional header to specify the beta version(s) you want to use.

  - `string`

  - `"computer-use-2024-10-22"`

  - `"computer-use-2025-01-24"`

  - `"output-128k-2025-02-19"`

  - `"mcp-client-2025-04-04"`

  - `"mcp-client-2025-11-20"`

  - `"dev-full-thinking-2025-05-14"`

  - `"interleaved-thinking-2025-05-14"`

  - `"code-execution-2025-05-22"`

  - `"context-1m-2025-08-07"`

  - `"context-management-2025-06-27"`

  - `"model-context-window-exceeded-2025-08-26"`

  - `"fast-mode-2026-02-01"`

  - `"output-300k-2026-03-24"`

  - `"user-profiles-2026-03-24"`

  - `"user-profiles-2026-08-18"`

  - `"user-profiles-2026-09-04"`

  - `"advisor-tool-2026-03-01"`

  - `"managed-agents-2026-04-01"`

  - `"dreaming-2026-04-21"`

  - `"thinking-token-count-2026-05-13"`

  - `"server-side-fallback-2026-06-01"`

  - `"server-side-fallback-2026-07-01"`

  - `"fallback-credit-2026-06-01"`

  - `"fallback-credit-2026-07-01"`

  - `"agent-memory-2026-07-22"`

  - `"mid-conversation-tool-changes-2026-07-01"`

  - `"compact-2026-01-12"`

  - `"computer-use-2025-11-24"`

  - `"mcp-tunnels-2026-06-22"`

  - `"structured-outputs-2025-11-13"`

  - `"task-budgets-2026-03-13"`

  - `"thinking-display-updates-2026-08-18"`

  - `"mid-conversation-output-config-2026-07-01"`

  - `"thinking-binding-controls-2026-08-01"`

  - `"mid-conversation-system-clear-at-2026-08-21"`

  - `"compact-2026-09-04"`

  - `"inline-tools-2026-09-15"`

  - `"mcp-client-2026-09-15"`

  - `"ce-plugins-2026-09-01"`

  - `"spend-limit-reads-2026-09-26"`

  - `"telemetry-destinations-2026-08-11"`

  - `"webhooks-2026-10-07"`

  - `"admin-user-sign-out-2026-10-08"`

  - `"message-threads-2026-08-12"`

  - `"analytics-usage-cost-2026-08-24"`

  - `"experimental-claude-tag-2026-10-21"`

  - `"admin-ip-allowlist-2026-10-22"`

  - `"ce-claude-code-managed-settings-2026-10-06"`

  - `"ce-connectors-2026-09-16"`

  - `"ce-project-tags-2026-10-09"`

  - `"efs-2026-10-01"`

  - `"google-managed-data-controls-2026-09-01"`

  - `"mcp-client-2026-11-21"`

  - `"platform-efs-attestation-2026-11-05"`

  - `"resumption-2026-10-08"`

  - `"thinking-display-titles-2026-12-01"`

  - `"user-profiles-billing-2026-10-01"`

- `"anthropic-workspace-id": optional string`

  Optional header to select the Workspace for this request. The value is a Workspace ID (for example, `wrkspc_011CZkZaBF1tNoB5wlCeusgy`).

  Only needed for credentials that can act on more than one Workspace. A credential that belongs to a specific Workspace may omit it; if sent, it must match that Workspace.
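A minimal sketch of assembling these headers, with `anthropic-workspace-id` sent only when a Workspace is selected. The `stats_headers` helper is a hypothetical name, and several beta values are joined into one comma-separated header value. The version and beta strings come from the examples on this page.

```bash
# Hypothetical helper: print the request headers, one per line.
# Usage: stats_headers BETA [BETA...]
stats_headers() {
  local betas
  # Multiple beta values are joined with commas in a single header.
  betas=$(IFS=,; printf '%s' "$*")

  printf 'anthropic-version: %s\n' '2026-10-21'
  printf 'anthropic-beta: %s\n' "$betas"

  # ANTHROPIC_WORKSPACE_ID holds the Workspace ID. Leave it unset for a
  # credential that already belongs to a single Workspace.
  if [ -n "${ANTHROPIC_WORKSPACE_ID:-}" ]; then
    printf 'anthropic-workspace-id: %s\n' "$ANTHROPIC_WORKSPACE_ID"
  fi
}

stats_headers managed-agents-2026-04-01
```

curl 7.55.0 and later can read headers from standard input, so the output can be piped into a request with `stats_headers managed-agents-2026-04-01 | curl -H @- ...`, followed by the authorization header and the URL.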

## Returns

- `BetaSelfHostedWorkQueueStats object`

  Statistics about the work queue for an environment.

  - `type: "work_queue_stats"`

    The object type.

    default: work_queue_stats

  - `depth: number`

    Number of work items waiting to be picked up.

  - `oldest_queued_at: string or null`

    RFC 3339 timestamp of the oldest item in the work stream, counting both queued and pending items. `null` if the stream is empty.

  - `pending: number`

    Number of work items being processed (polled but not yet acknowledged).

    default: 0

  - `workers_polling: number or null`

    Number of workers that have polled for work in the last 30 seconds. Requires workers to send `worker_id` with their poll requests.
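These fields are most useful read together: a nonzero `depth` means something different when no worker has polled recently. The sketch below shows one way to combine them. The `describe_queue` helper and its labels are hypothetical.

```bash
# Hypothetical helper: summarize the queue from three response fields.
# Usage: describe_queue DEPTH PENDING WORKERS_POLLING
describe_queue() {
  local depth="$1" pending="$2" workers="$3"

  if [ "$depth" -eq 0 ] && [ "$pending" -eq 0 ]; then
    echo "empty"                          # nothing waiting, nothing unacknowledged
  elif [ "$depth" -eq 0 ]; then
    echo "pending only"                   # every item has been picked up
  elif [ "$workers" = "null" ]; then
    echo "backlog, workers_polling null"  # the field can be null
  elif [ "$workers" -eq 0 ]; then
    echo "backlog, no recent pollers"     # no counted poll in the last 30 seconds
  else
    echo "backlog, workers polling"
  fi
}

describe_queue 5 0 0   # prints: backlog, no recent pollers
```

With a response saved as `stats.json` (a hypothetical file name) and `jq` installed, call it as `describe_queue $(jq -r '.depth, .pending, .workers_polling' stats.json)`. The count requires `worker_id` to be sent with poll requests.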

## Errors

Any method can also return the general [HTTP errors](https://platform.claude.com/docs/en/api/errors?sdk=http).

Each code below is the value of `error.details.error_code` in the response body.

- `claude_code_key_creator_not_member` (HTTP status 400)

  The API key belongs to the Claude Code workspace, and the user who created it is no longer a member of the organization or of that workspace.

- `organization_on_hold` (HTTP status 400)

  Anthropic has disabled the organization for trust and safety reasons. An organization disabled for any other reason, such as billing, does not get this code. `appeal_url`, when present, is where the organization can appeal.
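Both codes share HTTP status 400, so a client has to read `error.details.error_code` to tell them apart. A minimal sketch, where the `explain_error` helper is hypothetical and the messages are drawn from the descriptions above:

```bash
# Hypothetical helper: map an HTTP status and error code to a message.
# Usage: explain_error HTTP_STATUS [ERROR_CODE]
explain_error() {
  local http_status="$1" code="${2:-}"

  case "$http_status:$code" in
    400:claude_code_key_creator_not_member)
      echo "Key creator is no longer a member of the organization or of the Claude Code workspace."
      ;;
    400:organization_on_hold)
      echo "Organization is on hold; see appeal_url if the response includes it."
      ;;
    *)
      # Anything else falls back to the general HTTP error handling.
      echo "HTTP $http_status: see the general HTTP errors."
      ;;
  esac
}

explain_error 400 organization_on_hold
```

To obtain both arguments, save the body and print the status with `curl -o body.json -w '%{http_code}' ...`, then read the code with `jq -r '.error.details.error_code // empty' body.json` (`body.json` is a hypothetical file name).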

## Example

```bash
curl "https://api.anthropic.com/v1/environments/$ENVIRONMENT_ID/work/stats" \
    -H 'anthropic-version: 2026-10-21' \
    -H 'anthropic-beta: managed-agents-2026-04-01' \
    -H "Authorization: Bearer $ANTHROPIC_API_KEY"
```

### Response (200)

```json
{
  "depth": 0,
  "oldest_queued_at": "oldest_queued_at",
  "pending": 0,
  "type": "work_queue_stats",
  "workers_polling": 0
}
```
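One way to use this response is to poll until the queue drains. The sketch below repeats the request above until `depth` and `pending` are both `0`. The helpers `fetch_stats`, `int_field`, and `wait_for_drain`, and their default attempt count and interval, are hypothetical. The field extraction assumes the flat response shape shown above.

```bash
# Hypothetical helper: run the stats request; --fail returns nonzero on HTTP errors.
fetch_stats() {
  curl --silent --show-error --fail \
      "https://api.anthropic.com/v1/environments/$ENVIRONMENT_ID/work/stats" \
      -H 'anthropic-version: 2026-10-21' \
      -H 'anthropic-beta: managed-agents-2026-04-01' \
      -H "Authorization: Bearer $ANTHROPIC_API_KEY"
}

# Hypothetical helper: print the integer value of a field from JSON on stdin.
# Assumption: the object is flat and each key sits on the same line as its value.
int_field() {
  sed -n "s/.*\"$1\"[[:space:]]*:[[:space:]]*\([0-9][0-9]*\).*/\1/p"
}

# Hypothetical helper. Usage: wait_for_drain [MAX_ATTEMPTS] [INTERVAL_SECONDS]
# Returns 0 when drained, 1 when attempts run out, 2 when a request fails.
wait_for_drain() {
  local max="${1:-30}" interval="${2:-10}" attempt=0 body depth pending

  while [ "$attempt" -lt "$max" ]; do
    body=$(fetch_stats) || return 2
    depth=$(printf '%s\n' "$body" | int_field depth)
    pending=$(printf '%s\n' "$body" | int_field pending)
    if [ "$depth" = "0" ] && [ "$pending" = "0" ]; then
      return 0
    fi
    attempt=$((attempt + 1))
    sleep "$interval"
  done
  return 1
}
```

For example, `wait_for_drain 12 5 && echo drained` checks up to 12 times, 5 seconds apart. Zero counts show only that nothing is waiting or unacknowledged at that moment; new items can still arrive afterward.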

## Example (Claude Platform on AWS)

```bash
curl "https://aws-external-anthropic.$AWS_REGION.api.aws/v1/environments/$ENVIRONMENT_ID/work/stats" \
    -H 'anthropic-version: 2026-10-21' \
    -H 'anthropic-beta: managed-agents-2026-04-01' \
    --aws-sigv4 "aws:amz:$AWS_REGION:aws-external-anthropic" \
    --user "$AWS_ACCESS_KEY_ID:$AWS_SECRET_ACCESS_KEY" \
    -H "x-amz-security-token: $AWS_SESSION_TOKEN" \
    -H "anthropic-workspace-id: $ANTHROPIC_AWS_WORKSPACE_ID"
```

## Example (Google Cloud, Anthropic managed)

```bash
curl "https://claude.googleapis.com/v1/projects/$ANTHROPIC_GOOGLE_CLOUD_PROJECT/locations/global/workspaces/$ANTHROPIC_GOOGLE_CLOUD_WORKSPACE_ID/invoke/v1/environments/$ENVIRONMENT_ID/work/stats" \
    -H 'anthropic-version: 2026-10-21' \
    -H 'anthropic-beta: managed-agents-2026-04-01' \
    -H "Authorization: Bearer $(gcloud auth application-default print-access-token)"
```