---
title: Get RBAC Group
url: https://platform.claude.com/docs/en/api/beta/organization/rbac_groups/retrieve
---

# Get RBAC Group

**GET** `/v1/organizations/rbac_groups/{rbac_group_id}`

Retrieve an RBAC Group by ID.

The RBAC Groups API is available to Claude Enterprise organizations only.

## Path parameters

- `rbac_group_id: string`

  ID of the RBAC Group.

## Headers

- `"anthropic-version": optional string`

  The version of the Claude API you want to use.

  For details, see [versioning and version history](https://platform.claude.com/docs/en/api/versioning?sdk=http).

## Returns

- `BetaRBACGroup object`

  - `type: "rbac_group"`

    Object type.

    For RBAC Groups, this is always `"rbac_group"`.

    default: rbac_group

  - `id: string`

    ID of the RBAC Group.

  - `created_at: string`

    RFC 3339 timestamp of when the RBAC Group was created.

    format: date-time

  - `name: string`

    Name of the RBAC Group. Uniqueness is not enforced, so multiple groups can share a name.

  - `role_ids: array of string or null`

    RBAC Role IDs attached to this RBAC Group. Role attachment is managed in the admin settings and is read-only on this API. `null` means role data was temporarily unavailable, not that the group has no roles; retry the request to distinguish this case from an empty list.

  - `source_type: "direct" or "scim"`

    How the RBAC Group was created: `"direct"` for groups created directly (for example, in the organization's admin settings), `"scim"` for groups provisioned by the identity provider.

    - `"direct"`

    - `"scim"`

  - `updated_at: string`

    RFC 3339 timestamp of when the RBAC Group was last updated.

    format: date-time
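
Because `role_ids` can be `null` on an otherwise successful response, a client may want to retry until it receives an array. The following is a minimal Bash sketch of one way to do that. The `get_group_with_roles` helper, its exit codes, the default of three attempts, and the linear backoff are illustrative assumptions, not part of the API.

```bash
# Hypothetical helper: fetch an RBAC Group, retrying while role_ids is null.
# Usage: get_group_with_roles GROUP_ID [MAX_ATTEMPTS]
# Returns 0 on success, 1 if the request fails, 2 if role_ids stays null.
get_group_with_roles() {
  local group_id=$1
  local max_attempts=${2:-3} # Assumption: three attempts is an arbitrary default.
  local null_roles='"role_ids"[[:space:]]*:[[:space:]]*null'
  local attempt body

  for ((attempt = 1; attempt <= max_attempts; attempt++)); do
    # --fail makes curl exit non-zero on HTTP status 400 or above.
    body=$(curl --silent --show-error --fail \
      "https://api.anthropic.com/v1/organizations/rbac_groups/${group_id}" \
      -H 'anthropic-version: 2026-10-21' \
      -H "Authorization: Bearer ${ANTHROPIC_API_KEY}") || return 1

    # Any non-null value, including [], is treated as a definitive answer.
    if [[ ! $body =~ $null_roles ]]; then
      printf '%s\n' "$body"
      return 0
    fi

    # Assumption: linear backoff (1s, 2s, ...), skipped after the last attempt.
    if ((attempt < max_attempts)); then
      sleep "$attempt"
    fi
  done

  echo "role_ids still unavailable after ${max_attempts} attempts" >&2
  return 2
}
```

Call it as `get_group_with_roles "$RBAC_GROUP_ID" 5`. The separate exit code for a persistent `null` lets the caller treat the group's roles as unknown rather than absent.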

## Example

```bash
# Set RBAC_GROUP_ID and ANTHROPIC_API_KEY before running this command.
curl "https://api.anthropic.com/v1/organizations/rbac_groups/$RBAC_GROUP_ID" \
    -H 'anthropic-version: 2026-10-21' \
    -H "Authorization: Bearer $ANTHROPIC_API_KEY"
```

### Response (200)

```json
{
  "id": "rbac_group_012rppKaSVsmTo6NqRDXQXNF",
  "created_at": "2024-10-30T23:58:27.427722Z",
  "name": "Engineering",
  "role_ids": [
    "rbac_role_016J8xVtKpDq3Wy9ZmN2hR4s"
  ],
  "source_type": "direct",
  "type": "rbac_group",
  "updated_at": "2024-10-30T23:58:27.427722Z"
}
```
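
To read fields out of a response like this one, a small `jq` filter may be enough. This sketch assumes `jq` is installed; the `summarize_group` helper and its one-line output format are hypothetical.

```bash
# Hypothetical helper: read an RBAC Group object on stdin, print a summary line.
# Assumption: jq is available on PATH.
summarize_group() {
  jq -r '
    # Check for null first so missing role data is not counted as zero roles.
    (if .role_ids == null then "unavailable"
     else (.role_ids | length | tostring) end) as $roles
    | "\(.id) name=\(.name) source=\(.source_type) roles=\($roles)"
  '
}
```

Piping the response above into `summarize_group` prints `rbac_group_012rppKaSVsmTo6NqRDXQXNF name=Engineering source=direct roles=1`. The explicit `null` check matters because `jq` evaluates `null | length` to `0`, the same result as for an empty array. The summary leads with `id` because `name` is not guaranteed to be unique.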