---
title: Get RBAC Group Claude Code Managed Settings
url: https://platform.claude.com/docs/en/api/beta/organization/claude_code/managed_settings/rbac_groups/retrieve
---

# Get RBAC Group Claude Code Managed Settings

**GET** `/v1/organizations/claude_code/managed_settings/rbac_groups/{rbac_group_id}`

Retrieve an RBAC Group's Claude Code managed settings.

**Accepted credentials:** an organization-level Admin API key with the `read:claude_code_managed_settings` scope.

Every request must include the beta header `anthropic-beta: ce-claude-code-managed-settings-2026-10-06`. A request without it, or from an organization not enabled for this beta, returns `404`. The Claude Code Managed Settings API is in beta and is available to Claude Enterprise organizations only.

## Path parameters

- `rbac_group_id: string`

  The RBAC Group's ID, prefixed `rbac_group_`.
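
A minimal sketch of checking this prefix before building the request URL, so that a malformed ID fails locally. `managed_settings_url` is a hypothetical helper name, not part of the API, and it assumes nothing about the ID beyond the documented prefix.

```bash
# Hypothetical helper: prints the request URL, or fails if the ID lacks the prefix.
# Assumption: only the prefix is checked; the rest of the ID format is not validated.
managed_settings_url() {
  case "$1" in
    rbac_group_?*)
      printf '%s/%s\n' \
        'https://api.anthropic.com/v1/organizations/claude_code/managed_settings/rbac_groups' \
        "$1"
      ;;
    *)
      echo "expected an ID prefixed rbac_group_, got: '$1'" >&2
      return 1
      ;;
  esac
}

managed_settings_url rbac_group_012rppKaSVsmTo6NqRDXQXNF
```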

## Headers

- `"anthropic-version": optional string`

  The version of the Claude API you want to use.

  For details and the version history, see [versioning](https://platform.claude.com/docs/en/api/versioning?sdk=http).

- `"anthropic-beta": array of AnthropicBeta`

  This endpoint is in beta: requests must send `ce-claude-code-managed-settings-2026-10-06` in this header.

  - `string`

  - `"computer-use-2024-10-22"`

  - `"computer-use-2025-01-24"`

  - `"output-128k-2025-02-19"`

  - `"mcp-client-2025-04-04"`

  - `"mcp-client-2025-11-20"`

  - `"dev-full-thinking-2025-05-14"`

  - `"interleaved-thinking-2025-05-14"`

  - `"code-execution-2025-05-22"`

  - `"context-1m-2025-08-07"`

  - `"context-management-2025-06-27"`

  - `"model-context-window-exceeded-2025-08-26"`

  - `"fast-mode-2026-02-01"`

  - `"output-300k-2026-03-24"`

  - `"user-profiles-2026-03-24"`

  - `"user-profiles-2026-08-18"`

  - `"user-profiles-2026-09-04"`

  - `"advisor-tool-2026-03-01"`

  - `"managed-agents-2026-04-01"`

  - `"dreaming-2026-04-21"`

  - `"thinking-token-count-2026-05-13"`

  - `"server-side-fallback-2026-06-01"`

  - `"server-side-fallback-2026-07-01"`

  - `"fallback-credit-2026-06-01"`

  - `"fallback-credit-2026-07-01"`

  - `"agent-memory-2026-07-22"`

  - `"mid-conversation-tool-changes-2026-07-01"`

  - `"compact-2026-01-12"`

  - `"computer-use-2025-11-24"`

  - `"mcp-tunnels-2026-06-22"`

  - `"structured-outputs-2025-11-13"`

  - `"task-budgets-2026-03-13"`

  - `"thinking-display-updates-2026-08-18"`

  - `"mid-conversation-output-config-2026-07-01"`

  - `"thinking-binding-controls-2026-08-01"`

  - `"mid-conversation-system-clear-at-2026-08-21"`

  - `"compact-2026-09-04"`

  - `"inline-tools-2026-09-15"`

  - `"mcp-client-2026-09-15"`

  - `"ce-plugins-2026-09-01"`

  - `"spend-limit-reads-2026-09-26"`

  - `"telemetry-destinations-2026-08-11"`

  - `"webhooks-2026-10-07"`

  - `"admin-user-sign-out-2026-10-08"`

  - `"message-threads-2026-08-12"`

  - `"analytics-usage-cost-2026-08-24"`

  - `"experimental-claude-tag-2026-10-21"`

  - `"admin-ip-allowlist-2026-10-22"`

  - `"ce-claude-code-managed-settings-2026-10-06"`

  - `"ce-connectors-2026-09-16"`

  - `"ce-project-tags-2026-10-09"`

  - `"efs-2026-10-01"`

  - `"google-managed-data-controls-2026-09-01"`

  - `"mcp-client-2026-11-21"`

  - `"platform-efs-attestation-2026-11-05"`

  - `"resumption-2026-10-08"`

  - `"thinking-display-titles-2026-12-01"`

  - `"user-profiles-billing-2026-10-01"`
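
A minimal sketch of building this header so that the required beta is always present, assuming multiple beta names are sent as one comma-separated value. `beta_header` and `REQUIRED_BETA` are hypothetical names introduced for illustration.

```bash
# The beta this endpoint requires (REQUIRED_BETA is a hypothetical variable name).
REQUIRED_BETA='ce-claude-code-managed-settings-2026-10-06'

# Hypothetical helper: prints the header line, with the required beta first.
# Assumption: additional betas are joined with commas in a single header.
beta_header() {
  local value="$REQUIRED_BETA" beta
  for beta in "$@"; do
    # Skip the required beta if the caller passed it again.
    if [ "$beta" != "$REQUIRED_BETA" ]; then
      value="$value,$beta"
    fi
  done
  printf 'anthropic-beta: %s\n' "$value"
}

beta_header
```

The output can be passed directly to `curl`, for example `-H "$(beta_header)"`.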

## Returns

- `BetaClaudeCodeRBACGroupManagedSettings object`

  - `type: "claude_code_rbac_group_managed_settings"`

    Always `claude_code_rbac_group_managed_settings`.

    default: claude_code_rbac_group_managed_settings

  - `created_at: string`

    When the settings document this group uses was first stored, in RFC 3339 format. This can be earlier than when the group got its settings, and it changes if the group gets a different document.

    format: date-time

  - `rbac_group_id: string`

    The RBAC Group's ID, prefixed `rbac_group_`.

  - `rbac_group_status: BetaClaudeCodeRBACGroupStatus`

    Whether the group is still one of the organization's RBAC Groups. Its `type` is `active` if it is, `deleted` if it is not, and `unknown` if that cannot be checked right now. A deleted group's settings stay in `rbac_group_order` but match no member.

    - `BetaClaudeCodeRBACGroupStatusActive object`

      - `type: "active"`

        Always `active`.

        default: active

    - `BetaClaudeCodeRBACGroupStatusDeleted object`

      - `type: "deleted"`

        Always `deleted`.

        default: deleted

    - `BetaClaudeCodeRBACGroupStatusUnknown object`

      - `type: "unknown"`

        Always `unknown`.

        default: unknown

  - `settings: map[unknown] or null`

    The group's settings document, or `null` if the stored document can no longer be read. To fix this, replace the document.

  - `updated_at: string`

    When this group's settings or its position in `rbac_group_order` last changed, in RFC 3339 format. The position changes whenever the number of groups ahead of this group changes.

    format: date-time
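
A minimal sketch of how a client might interpret `rbac_group_status` together with a possibly `null` `settings` field. `describe_group`, `describe_response`, and the messages they print are hypothetical, and `describe_response` assumes `jq` is installed.

```bash
# Hypothetical helper. $1: rbac_group_status.type; $2: JSON type of `settings`.
describe_group() {
  case "$1" in
    active)  echo 'group: active' ;;
    deleted) echo 'group: deleted; settings match no member' ;;
    unknown) echo 'group: status cannot be checked right now' ;;
    *)       echo "group: unrecognized status '$1'" ;;
  esac

  # A null settings field means the stored document can no longer be read.
  if [ "$2" = 'null' ]; then
    echo 'settings: unreadable; replace the document'
  else
    echo 'settings: readable'
  fi
}

# Hypothetical helper: reads a 200 response body on stdin. Assumes jq is installed.
describe_response() {
  local body
  body=$(cat)
  describe_group \
    "$(printf '%s' "$body" | jq -r '.rbac_group_status.type')" \
    "$(printf '%s' "$body" | jq -r '.settings | type')"
}

describe_group deleted null
```

The sketch reports the two fields separately rather than assuming one determines the other, and it keeps `unknown` distinct from `deleted` because `unknown` only means the check could not be made.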

## Errors

Each code below is the value of `error.details.error_code` in the response body.

In addition to these codes, any method can return the general [HTTP errors](https://platform.claude.com/docs/en/api/errors?sdk=http).

- `cmek_feature_unsupported` (HTTP status 400)

  The stored settings document cannot currently be read or replaced. Contact support. If you no longer need these settings, you can instead delete the group's settings or clear the default.

- `cmek_key_disabled` (HTTP status 400)

  The workspace's customer-managed encryption key is disabled or revoked. Re-enable the key, then retry.

- `rbac_group_managed_settings_not_found` (HTTP status 404)

  This RBAC Group has no Claude Code managed settings.
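
A `404` can mean that the group has no settings, that the beta header is missing, or that the organization is not enabled for the beta, so the status alone is not enough to choose a response. A minimal sketch of branching on `error_code` first. `explain_error` and its messages are hypothetical.

```bash
# Hypothetical helper. $1: HTTP status; $2: error.details.error_code (may be empty).
explain_error() {
  case "$2" in
    cmek_feature_unsupported)
      echo 'contact support, or delete the settings if no longer needed' ;;
    cmek_key_disabled)
      echo 're-enable the encryption key, then retry' ;;
    rbac_group_managed_settings_not_found)
      echo 'group has no managed settings' ;;
    *)
      # A missing beta header, or an organization not enabled for the beta, returns 404.
      if [ "$1" = '404' ]; then
        echo 'check the anthropic-beta header and beta enablement'
      else
        echo "general HTTP error $1"
      fi
      ;;
  esac
}

explain_error 404 rbac_group_managed_settings_not_found
```

With `jq` installed, the second argument can be read from the response body with `jq -r '.error.details.error_code // empty'`.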

## Example

```bash
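# RBAC_GROUP_ID: the group's ID, prefixed rbac_group_.
# ANTHROPIC_API_KEY: an organization-level Admin API key with the
# read:claude_code_managed_settings scope.
curl "https://api.anthropic.com/v1/organizations/claude_code/managed_settings/rbac_groups/$RBAC_GROUP_ID" \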
    -H 'anthropic-version: 2026-10-21' \
    -H 'anthropic-beta: ce-claude-code-managed-settings-2026-10-06' \
    -H "Authorization: Bearer $ANTHROPIC_API_KEY"
```

### Response (200)

```json
{
  "created_at": "2019-12-27T18:11:19.117Z",
  "rbac_group_id": "rbac_group_012rppKaSVsmTo6NqRDXQXNF",
  "rbac_group_status": {
    "type": "active"
  },
  "settings": {
    "foo": "bar"
  },
  "type": "claude_code_rbac_group_managed_settings",
  "updated_at": "2019-12-27T18:11:19.117Z"
}
```
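
By default, `curl` exits successfully even on a `400` or `404`. A minimal sketch of wrapping the same request so that a script can tell success from failure. `fetch_group_settings` and its exit codes are hypothetical; the URL and headers are copied from the example request.

```bash
# Hypothetical helper. $1: RBAC Group ID. Prints the body on HTTP 200.
# Exit codes (chosen for this sketch): 1 for a non-200 status, 2 if curl itself fails.
fetch_group_settings() {
  local response status body

  # -w appends the HTTP status on its own line after the body.
  response=$(curl -sS -w '\n%{http_code}' \
    "https://api.anthropic.com/v1/organizations/claude_code/managed_settings/rbac_groups/$1" \
    -H 'anthropic-version: 2026-10-21' \
    -H 'anthropic-beta: ce-claude-code-managed-settings-2026-10-06' \
    -H "Authorization: Bearer $ANTHROPIC_API_KEY") || return 2

  # Last line is the status; everything before it is the body.
  status=$(printf '%s\n' "$response" | tail -n 1)
  body=$(printf '%s\n' "$response" | sed '$d')

  if [ "$status" = '200' ]; then
    printf '%s\n' "$body"
  else
    printf 'HTTP %s: %s\n' "$status" "$body" >&2
    return 1
  fi
}
```

Call it as `fetch_group_settings "$RBAC_GROUP_ID"`. On failure the body goes to stderr, so `error.details.error_code` remains visible without reaching a downstream pipe.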