---
title: Get RBAC Group Default Claude Code Managed Settings
url: https://platform.claude.com/docs/en/api/beta/organization/claude_code/managed_settings/rbac_group_default/retrieve
---

# Get RBAC Group Default Claude Code Managed Settings

**GET** `/v1/organizations/claude_code/managed_settings/rbac_group_default`

Retrieve the default Claude Code managed settings. In `rbac_groups` mode, these are the settings applied to members who belong to no RBAC Group listed in `rbac_group_order`.
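
A minimal sketch of that fallback rule, assuming group names contain no spaces and are passed as space-separated lists. The helper `receives_default` and the group names are hypothetical and not part of the API; the sketch only shows which members the default applies to, not how the service resolves settings internally.

```bash
# Hypothetical helper (not part of the API).
# $1: groups in rbac_group_order, $2: groups the member belongs to.
# Assumption: both are space-separated lists of names without spaces.
receives_default() {
  local order="$1" member_groups="$2" listed group
  for listed in $order; do
    for group in $member_groups; do
      if [ "$listed" = "$group" ]; then
        echo "no"   # the member is in a listed group, so the default does not apply
        return
      fi
    done
  done
  echo "yes"        # no overlap with rbac_group_order: the default applies
}

# Hypothetical group names, for illustration only.
receives_default "engineering security" "sales"           # prints: yes
receives_default "engineering security" "sales security"  # prints: no
```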

**Accepted credentials:** an organization-level Admin API key with the `read:claude_code_managed_settings` scope.

Every request must include the beta header `anthropic-beta: ce-claude-code-managed-settings-2026-10-06`. A request without it, or from an organization not enabled for this beta, returns `404`. The Claude Code Managed Settings API is in beta and is available to Claude Enterprise organizations only.
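
Because a `404` here can point to a missing beta header or to an organization that is not enabled, it can help to capture the status code separately from the body. A minimal sketch, assuming `curl` is installed and `ANTHROPIC_API_KEY` holds a key with the scope above; `fetch_default_settings`, `explain_status`, and the messages are hypothetical.

```bash
# Hypothetical helper: writes the response body to the file in $1
# and prints only the HTTP status code.
fetch_default_settings() {
  curl -sS -o "$1" -w '%{http_code}' \
    https://api.anthropic.com/v1/organizations/claude_code/managed_settings/rbac_group_default \
    -H 'anthropic-version: 2026-10-21' \
    -H 'anthropic-beta: ce-claude-code-managed-settings-2026-10-06' \
    -H "Authorization: Bearer $ANTHROPIC_API_KEY"
}

# Hypothetical helper: maps a status code to a short hint.
explain_status() {
  case "$1" in
    200) echo "ok" ;;
    404) echo "check the beta header and whether the organization is enabled" ;;
    *)   echo "inspect the error body" ;;
  esac
}

explain_status 404  # prints: check the beta header and whether the organization is enabled
```

To combine the two, run `explain_status "$(fetch_default_settings response.json)"`, where `response.json` is any writable path.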

## Headers

- `"anthropic-version": optional string`

  The version of the Claude API you want to use.

  Read more about versioning and our version history [here](https://platform.claude.com/docs/en/api/versioning?sdk=http).

- `"anthropic-beta": array of AnthropicBeta`

  This endpoint is in beta: requests must send `ce-claude-code-managed-settings-2026-10-06` in this header.

  - `string`

  - `"computer-use-2024-10-22"`

  - `"computer-use-2025-01-24"`

  - `"output-128k-2025-02-19"`

  - `"mcp-client-2025-04-04"`

  - `"mcp-client-2025-11-20"`

  - `"dev-full-thinking-2025-05-14"`

  - `"interleaved-thinking-2025-05-14"`

  - `"code-execution-2025-05-22"`

  - `"context-1m-2025-08-07"`

  - `"context-management-2025-06-27"`

  - `"model-context-window-exceeded-2025-08-26"`

  - `"fast-mode-2026-02-01"`

  - `"output-300k-2026-03-24"`

  - `"user-profiles-2026-03-24"`

  - `"user-profiles-2026-08-18"`

  - `"user-profiles-2026-09-04"`

  - `"advisor-tool-2026-03-01"`

  - `"managed-agents-2026-04-01"`

  - `"dreaming-2026-04-21"`

  - `"thinking-token-count-2026-05-13"`

  - `"server-side-fallback-2026-06-01"`

  - `"server-side-fallback-2026-07-01"`

  - `"fallback-credit-2026-06-01"`

  - `"fallback-credit-2026-07-01"`

  - `"agent-memory-2026-07-22"`

  - `"mid-conversation-tool-changes-2026-07-01"`

  - `"compact-2026-01-12"`

  - `"computer-use-2025-11-24"`

  - `"mcp-tunnels-2026-06-22"`

  - `"structured-outputs-2025-11-13"`

  - `"task-budgets-2026-03-13"`

  - `"thinking-display-updates-2026-08-18"`

  - `"mid-conversation-output-config-2026-07-01"`

  - `"thinking-binding-controls-2026-08-01"`

  - `"mid-conversation-system-clear-at-2026-08-21"`

  - `"compact-2026-09-04"`

  - `"inline-tools-2026-09-15"`

  - `"mcp-client-2026-09-15"`

  - `"ce-plugins-2026-09-01"`

  - `"spend-limit-reads-2026-09-26"`

  - `"telemetry-destinations-2026-08-11"`

  - `"webhooks-2026-10-07"`

  - `"admin-user-sign-out-2026-10-08"`

  - `"message-threads-2026-08-12"`

  - `"analytics-usage-cost-2026-08-24"`

  - `"experimental-claude-tag-2026-10-21"`

  - `"admin-ip-allowlist-2026-10-22"`

  - `"ce-claude-code-managed-settings-2026-10-06"`

  - `"ce-connectors-2026-09-16"`

  - `"ce-project-tags-2026-10-09"`

  - `"efs-2026-10-01"`

  - `"google-managed-data-controls-2026-09-01"`

  - `"mcp-client-2026-11-21"`

  - `"platform-efs-attestation-2026-11-05"`

  - `"resumption-2026-10-08"`

  - `"thinking-display-titles-2026-12-01"`

  - `"user-profiles-billing-2026-10-01"`
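
Since `anthropic-beta` takes an array, a request may carry more than one value. A minimal sketch that always keeps the required value first, assuming multiple values can be sent as one comma-separated header; `beta_header` is a hypothetical helper, and the extra value is taken from the list above only for illustration.

```bash
# Hypothetical helper: builds the anthropic-beta header line.
# Assumption: multiple beta values are joined with commas in one header.
beta_header() {
  local required='ce-claude-code-managed-settings-2026-10-06'
  local value="$required" extra
  for extra in "$@"; do
    # Skip the required value so it is not listed twice.
    if [ "$extra" != "$required" ]; then
      value="$value,$extra"
    fi
  done
  printf 'anthropic-beta: %s\n' "$value"
}

beta_header
# prints: anthropic-beta: ce-claude-code-managed-settings-2026-10-06
beta_header ce-plugins-2026-09-01
# prints: anthropic-beta: ce-claude-code-managed-settings-2026-10-06,ce-plugins-2026-09-01
```

The output can be passed to `curl` as `-H "$(beta_header)"`.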

## Returns

- `BetaClaudeCodeRBACGroupDefaultManagedSettings object`

  - `type: "claude_code_rbac_group_default_managed_settings"`

    Always `claude_code_rbac_group_default_managed_settings`.

    default: claude_code_rbac_group_default_managed_settings

  - `settings: map[unknown] or null`

    The default settings document, or `null` if none are set or the document can no longer be read. To tell these cases apart, check `updated_at`: it is `null` only when none are set. An unreadable document stays `null` until it is replaced.

  - `updated_at: string or null`

    When the default settings last changed, in RFC 3339 format, or `null` if none are set.

    format: date-time
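
Together, `settings` and `updated_at` distinguish three states. A minimal sketch, assuming both fields have already been extracted as text with JSON `null` rendered as the literal string `null`; `classify_settings` and the state names are hypothetical.

```bash
# Hypothetical helper (not part of the API).
# $1: the settings field as JSON text, $2: the updated_at field as text.
# Assumption: JSON null arrives as the literal string "null".
classify_settings() {
  if [ "$1" != "null" ]; then
    echo "set"         # a readable document was returned
  elif [ "$2" = "null" ]; then
    echo "unset"       # no default settings are set
  else
    echo "unreadable"  # a document exists but can no longer be read
  fi
}

classify_settings '{"foo":"bar"}' '2019-12-27T18:11:19.117Z'  # prints: set
classify_settings 'null' 'null'                               # prints: unset
classify_settings 'null' '2019-12-27T18:11:19.117Z'           # prints: unreadable
```

With `jq` installed and the response saved to a hypothetical `response.json`, the call would be `classify_settings "$(jq -c '.settings' response.json)" "$(jq -r '.updated_at' response.json)"`.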

## Errors

Any method can also return the general [HTTP errors](https://platform.claude.com/docs/en/api/errors?sdk=http).

Each code below is the value of `error.details.error_code` in the response body.

- `cmek_feature_unsupported` (HTTP status 400)

  The stored settings document cannot currently be read or replaced. Contact support or, if you no longer need these settings, delete the group's settings or clear the default.

- `cmek_key_disabled` (HTTP status 400)

  The workspace's customer-managed encryption key is disabled or revoked. Re-enable the key, then retry.
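
Both codes share HTTP status 400, so a client needs `error.details.error_code` to choose a next step. A minimal sketch, assuming the code has already been extracted from the response body; `next_step` and its messages are hypothetical paraphrases of the guidance above.

```bash
# Hypothetical helper: maps error.details.error_code ($1) to a suggested action.
next_step() {
  case "$1" in
    cmek_feature_unsupported)
      echo "contact support, or delete the group's settings or clear the default" ;;
    cmek_key_disabled)
      echo "re-enable the encryption key, then retry" ;;
    *)
      # Empty or unrecognized code: fall back to the general HTTP errors.
      echo "see the general HTTP errors" ;;
  esac
}

next_step cmek_key_disabled  # prints: re-enable the encryption key, then retry
```

With `jq` installed and the error body saved to a hypothetical `response.json`, the code can be read with `jq -r '.error.details.error_code // empty' response.json`.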

## Example

```bash
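# ANTHROPIC_API_KEY must hold an organization-level Admin API key
# with the read:claude_code_managed_settings scope.
curl https://api.anthropic.com/v1/organizations/claude_code/managed_settings/rbac_group_default \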
    -H 'anthropic-version: 2026-10-21' \
    -H 'anthropic-beta: ce-claude-code-managed-settings-2026-10-06' \
    -H "Authorization: Bearer $ANTHROPIC_API_KEY"
```

### Response (200)

```json
{
  "settings": {
    "foo": "bar"
  },
  "type": "claude_code_rbac_group_default_managed_settings",
  "updated_at": "2019-12-27T18:11:19.117Z"
}
```