---
title: Get RBAC Role
url: https://platform.claude.com/docs/en/api/beta/organization/rbac_roles/retrieve
---

# Get RBAC Role

**GET** `/v1/organizations/rbac_roles/{rbac_role_id}`

Retrieve a role-based access control (RBAC) Role by ID.

The RBAC Roles API is available to Claude Enterprise organizations only.

## Path parameters

- `rbac_role_id: string`

  ID of the RBAC Role.

## Headers

- `"anthropic-version": optional string`

  The version of the Claude API you want to use.

  For details, see [versioning and version history](https://platform.claude.com/docs/en/api/versioning?sdk=http).

## Returns

- `BetaRBACRole object`

  - `type: "rbac_role"`

    Object type.

    For RBAC Roles, this is always `"rbac_role"`.

    default: rbac_role

  - `id: string`

    ID of the RBAC Role.

  - `created_at: string`

    RFC 3339 datetime string indicating when the RBAC Role was created.

    format: date-time

  - `display_name: string`

    Name of the RBAC Role. For a built-in role, this is Anthropic's name for the access that the role grants. Anthropic may change this name, so store the role's `id` when you need a lasting reference to it.

  - `source: BetaRBACRoleSource`

    Whether the RBAC Role is built-in or custom. More values of `type` may be added, so do not assume that a role is `custom` just because it is not `built_in`.

    - `BetaRBACRoleSourceBuiltIn object`

      - `type: "built_in"`

        Anthropic provisions the RBAC Role, and the organization's administrators cannot change or delete it.

        default: built_in

    - `BetaRBACRoleSourceCustom object`

      - `type: "custom"`

        The organization's administrators can change and delete the RBAC Role.

        default: custom

  - `updated_at: string`

    RFC 3339 datetime string indicating when the RBAC Role was last updated.

    format: date-time
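
Because more values of `source.type` may be added, client code should match each known value explicitly and keep a fallback branch. A minimal sketch follows. The `role_editability` helper, its output labels, and the `new_type` value are hypothetical and are not part of the API.

```bash
# Hypothetical helper: takes the value of source.type and prints whether
# the organization's administrators can change or delete the role.
role_editability() {
  case "$1" in
    built_in) echo "read-only" ;; # provisioned by Anthropic
    custom)   echo "editable" ;;  # administrators can change and delete it
    *)        echo "unknown" ;;   # unrecognized type: do not assume custom
  esac
}

role_editability built_in # prints: read-only
role_editability custom   # prints: editable
role_editability new_type # prints: unknown (new_type is a made-up value)
```

Returning `unknown` lets the caller choose a cautious default, such as hiding edit controls, instead of offering an action the role may not allow.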

## Errors

Each code below is the value of `error.details.error_code` in the response body. In addition to these codes, any method can return the general [HTTP errors](https://platform.claude.com/docs/en/api/errors?sdk=http).

- `organization_type_not_supported` (HTTP status 400)

  The endpoint does not support the organization's type. Each endpoint's description says which organization types it supports.

- `parent_organization_required` (HTTP status 400)

  The endpoint serves only organizations that belong to a parent organization, and this organization has no parent.

- `rbac_role_not_found` (HTTP status 404)

  No RBAC Role with this ID was found.
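
Two of these codes share HTTP status 400, so the status alone does not identify the failure. The sketch below branches on `error.details.error_code` instead. The `describe_role_error` helper and its messages are hypothetical, the sample body is trimmed to the one documented field, and the `sed` extraction assumes `error_code` appears at most once in the body.

```bash
# Hypothetical helper: reads an error response body on stdin and prints
# a message for the documented error code it contains.
describe_role_error() {
  # Assumption: "error_code" appears at most once, as a plain string.
  code=$(sed -n 's/.*"error_code"[[:space:]]*:[[:space:]]*"\([^"]*\)".*/\1/p')
  case "$code" in
    organization_type_not_supported) echo "organization type not supported" ;;
    parent_organization_required)    echo "parent organization required" ;;
    rbac_role_not_found)             echo "role not found" ;;
    *)                               echo "other error" ;; # no code, or an unlisted one
  esac
}

# Sample body, trimmed to the documented field (real bodies may hold more).
body='{"error":{"details":{"error_code":"rbac_role_not_found"}}}'
printf '%s\n' "$body" | describe_role_error # prints: role not found
```

If `jq` is available, `jq -r '.error.details.error_code // empty'` is a more robust way to read the code than `sed`.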

## Example

```bash
# Set RBAC_ROLE_ID and ANTHROPIC_API_KEY in the environment before running.
curl "https://api.anthropic.com/v1/organizations/rbac_roles/$RBAC_ROLE_ID" \
    -H 'anthropic-version: 2026-10-21' \
    -H "Authorization: Bearer $ANTHROPIC_API_KEY"
```
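
By default, `curl` exits successfully even when the server returns a 400 or 404, so a script has to check the status itself. A minimal sketch that wraps the same request follows. The `get_rbac_role` function name and its error format are hypothetical.

```bash
# Hypothetical wrapper: prints the role JSON on HTTP 200; otherwise prints
# the status and body to stderr and returns 1.
get_rbac_role() {
  # -w appends the HTTP status code on its own line after the body.
  response=$(curl -sS -w '\n%{http_code}' \
    "https://api.anthropic.com/v1/organizations/rbac_roles/$1" \
    -H 'anthropic-version: 2026-10-21' \
    -H "Authorization: Bearer $ANTHROPIC_API_KEY") || return 1

  http_status=$(printf '%s\n' "$response" | tail -n 1) # last line
  http_body=$(printf '%s\n' "$response" | sed '$d')    # everything before it

  if [ "$http_status" = "200" ]; then
    printf '%s\n' "$http_body"
  else
    printf 'HTTP %s: %s\n' "$http_status" "$http_body" >&2
    return 1
  fi
}

# Send the request only when a role ID has been provided.
if [ -n "${RBAC_ROLE_ID:-}" ]; then
  get_rbac_role "$RBAC_ROLE_ID"
fi
```

Keeping the body on failure preserves `error.details.error_code` for the caller to inspect.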

### Response (200)

```json
{
  "id": "rbac_role_016J8xVtKpDq3Wy9ZmN2hR4s",
  "created_at": "2024-10-30T23:58:27.427722Z",
  "display_name": "Project Editor",
  "source": {
    "type": "built_in"
  },
  "type": "rbac_role",
  "updated_at": "2024-10-30T23:58:27.427722Z"
}
```
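
Since Anthropic may change the `display_name` of a built-in role, a stored reference should be keyed on `id`, with the name kept only as a label. The sketch below reads both fields from a trimmed copy of the sample response. The `json_string` helper is hypothetical and assumes the key appears once and its value contains no escaped quotes.

```bash
# Hypothetical helper: prints the string value of key $1 from JSON on stdin.
# Assumption: the key appears once and its value has no escaped quotes.
json_string() {
  sed -n "s/.*\"$1\"[[:space:]]*:[[:space:]]*\"\([^\"]*\)\".*/\1/p"
}

# Sample response, trimmed to the two fields used here.
response='{
  "id": "rbac_role_016J8xVtKpDq3Wy9ZmN2hR4s",
  "display_name": "Project Editor"
}'

role_id=$(printf '%s\n' "$response" | json_string id)             # lasting reference
role_name=$(printf '%s\n' "$response" | json_string display_name) # label only

# Print a tab-separated record keyed by the ID.
printf '%s\t%s\n' "$role_id" "$role_name"
```

This helper is not suitable for `type`, which appears both at the top level and inside `source`; use a full JSON parser such as `jq` for that field.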