---
title: Get Review Notice
url: https://platform.claude.com/docs/en/api/beta/compliance/review/notices/retrieve
---

# Get Review Notice

**GET** `/v1/compliance/review/notices/{notice_id}`

Retrieve a single review notice by its ID.

If the API key can't list a notice, this endpoint returns the same 404 that it returns for a notice that doesn't exist.

An Admin API key with the `read:compliance_review_cases` scope can call this endpoint.
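
Because a 404 can mean either "doesn't exist" or "not visible to this key", a client can't tell the two cases apart. The following is a minimal sketch of one way to handle that. The `get_notice` function, its messages, and its return codes are hypothetical, and it assumes `ANTHROPIC_API_KEY` holds a key with the required scope.

```bash
# Hypothetical helper: fetch one notice and branch on the HTTP status code.
# Assumption: ANTHROPIC_API_KEY holds an Admin API key with the
# read:compliance_review_cases scope.
get_notice() {
  local notice_id=$1 body_file http_code rc
  body_file=$(mktemp)

  # Write the body to a file and capture only the status code.
  # "|| true" lets a network failure fall through to the catch-all branch.
  http_code=$(curl -sS -o "$body_file" -w '%{http_code}' \
    "https://api.anthropic.com/v1/compliance/review/notices/$notice_id" \
    -H 'anthropic-version: 2026-10-21' \
    -H "Authorization: Bearer $ANTHROPIC_API_KEY") || true

  case "$http_code" in
    200) cat "$body_file"; rc=0 ;;
    # A 404 covers both a missing notice and one this key can't list.
    404) echo "notice $notice_id is missing or not visible to this key" >&2; rc=1 ;;
    *)   echo "unexpected status: $http_code" >&2; rc=2 ;;
  esac

  rm -f "$body_file"
  return "$rc"
}
```

For example, `get_notice "$NOTICE_ID" > notice.json` saves the notice on success and reports failures on standard error.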

## Path parameters

- `notice_id: string`

  The ID of the notice (`rvn_...`).

## Headers

- `"anthropic-version": optional string`

  The version of the Claude API you want to use.

  For details, see [versioning and version history](https://platform.claude.com/docs/en/api/versioning?sdk=http).

- `"anthropic-beta": optional array of AnthropicBeta`

  The beta version or versions you want to use.

  - `string`

  - `"computer-use-2024-10-22"`

  - `"computer-use-2025-01-24"`

  - `"output-128k-2025-02-19"`

  - `"mcp-client-2025-04-04"`

  - `"mcp-client-2025-11-20"`

  - `"dev-full-thinking-2025-05-14"`

  - `"interleaved-thinking-2025-05-14"`

  - `"code-execution-2025-05-22"`

  - `"context-1m-2025-08-07"`

  - `"context-management-2025-06-27"`

  - `"model-context-window-exceeded-2025-08-26"`

  - `"fast-mode-2026-02-01"`

  - `"output-300k-2026-03-24"`

  - `"user-profiles-2026-03-24"`

  - `"user-profiles-2026-08-18"`

  - `"user-profiles-2026-09-04"`

  - `"advisor-tool-2026-03-01"`

  - `"managed-agents-2026-04-01"`

  - `"dreaming-2026-04-21"`

  - `"thinking-token-count-2026-05-13"`

  - `"server-side-fallback-2026-06-01"`

  - `"server-side-fallback-2026-07-01"`

  - `"fallback-credit-2026-06-01"`

  - `"fallback-credit-2026-07-01"`

  - `"agent-memory-2026-07-22"`

  - `"mid-conversation-tool-changes-2026-07-01"`

  - `"compact-2026-01-12"`

  - `"computer-use-2025-11-24"`

  - `"mcp-tunnels-2026-06-22"`

  - `"structured-outputs-2025-11-13"`

  - `"task-budgets-2026-03-13"`

  - `"thinking-display-updates-2026-08-18"`

  - `"mid-conversation-output-config-2026-07-01"`

  - `"thinking-binding-controls-2026-08-01"`

  - `"mid-conversation-system-clear-at-2026-08-21"`

  - `"compact-2026-09-04"`

  - `"inline-tools-2026-09-15"`

  - `"mcp-client-2026-09-15"`

  - `"ce-plugins-2026-09-01"`

  - `"spend-limit-reads-2026-09-26"`

  - `"telemetry-destinations-2026-08-11"`

  - `"webhooks-2026-10-07"`

  - `"admin-user-sign-out-2026-10-08"`

  - `"message-threads-2026-08-12"`

  - `"analytics-usage-cost-2026-08-24"`

  - `"experimental-claude-tag-2026-10-21"`

  - `"admin-ip-allowlist-2026-10-22"`

  - `"ce-claude-code-managed-settings-2026-10-06"`

  - `"ce-connectors-2026-09-16"`

  - `"ce-project-tags-2026-10-09"`

  - `"efs-2026-10-01"`

  - `"google-managed-data-controls-2026-09-01"`

  - `"mcp-client-2026-11-21"`

  - `"platform-efs-attestation-2026-11-05"`

  - `"resumption-2026-10-08"`

  - `"thinking-display-titles-2026-12-01"`

  - `"user-profiles-billing-2026-10-01"`
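
Because `anthropic-beta` is an array, it has to be serialized into header text. The following minimal sketch assumes the values are sent as one comma-separated list. The `beta_header` function is hypothetical, and `first-beta` and `second-beta` are placeholders rather than real beta names.

```bash
# Hypothetical helper: build an anthropic-beta header from its arguments.
# Assumption: multiple values are joined with commas in a single header.
beta_header() {
  # "$*" joins the arguments with the first character of IFS.
  local IFS=,
  printf 'anthropic-beta: %s\n' "$*"
}

# Placeholder names, not real beta versions.
beta_header first-beta second-beta
# prints: anthropic-beta: first-beta,second-beta
```

To send the header, pass the result to curl with `-H "$(beta_header first-beta second-beta)"`.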

## Returns

- `BetaComplianceReviewNotice object`

  A message from Anthropic to an organization about its review cases or about the organization as a whole, such as a request to respond by a date, a warning, or a question. A notice doesn't change after Anthropic sends it.

  - `type: "compliance_review_notice"`

    The object type, always `compliance_review_notice`.

  - `id: string`

    The unique ID of the notice (`rvn_...`).

  - `case_ids: array of string`

    The IDs of the cases that the notice is about (`rvc_...`). Empty when the notice is about the whole organization.

  - `created_at: string`

    When Anthropic sent the notice.

    format: date-time

  - `kind: BetaComplianceReviewNoticeKind`

    What kind of notice this is.

    - `BetaComplianceReviewNoticeKindResponseRequested object`

      Anthropic asks the organization to respond to the cases in the notice's `case_ids`.

      - `type: "response_requested"`

    - `BetaComplianceReviewNoticeKindWarning object`

      Anthropic warns the organization. If the notice needs an answer, its `message` explains how to reply.

      - `type: "warning"`

    - `BetaComplianceReviewNoticeKindQuestion object`

      Anthropic asks the organization a question. The notice's `message` explains how to reply.

      - `type: "question"`

    - `BetaComplianceReviewNoticeKindActionTaken object`

      Anthropic took an action, such as a suspension. If the notice needs an answer, its `message` explains how to reply.

      - `type: "action_taken"`

      - `action: BetaComplianceReviewNoticeAction`

        The action that Anthropic took.

        - `BetaComplianceReviewWarningLetterAction object`

          Anthropic emailed the organization a warning.

          - `type: "warning_letter"`

        - `BetaComplianceReviewOrganizationBannedAction object`

          Anthropic suspended the whole organization.

          - `type: "organization_banned"`

        - `BetaComplianceReviewOtherAction object`

          Anthropic took some other action. Only the notice's `message` names it.

          - `type: "other"`

  - `message: string`

    The text of the notice.

  - `organization_id: string`

    The UUID of the organization that the notice is for.

  - `respond_by: string or null`

    The time by which Anthropic asks for an answer. Null when there is no deadline. Missing this deadline changes nothing on a case, and the window to respond to a case can close before this time.

    format: date-time
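
The `kind` field is a union tagged by `type`, and only the `action_taken` variant carries a nested `action` with its own `type`. The following minimal sketch dispatches on both tags. The `describe_kind` function and its summary strings are hypothetical.

```bash
# Hypothetical helper: summarize a notice from kind.type and, for
# action_taken notices, kind.action.type.
describe_kind() {
  local kind=$1 action=${2:-}
  case "$kind" in
    response_requested) echo "respond to the cases in case_ids" ;;
    warning)            echo "warning: check message for reply steps" ;;
    question)           echo "question: message explains how to reply" ;;
    action_taken)
      case "$action" in
        warning_letter)      echo "action taken: warning emailed" ;;
        organization_banned) echo "action taken: organization suspended" ;;
        # Covers "other" and any action type not listed on this page.
        *)                   echo "action taken: see message" ;;
      esac
      ;;
    # Assumption: kinds not listed on this page could appear later.
    *) echo "unrecognized kind: $kind" ;;
  esac
}

describe_kind action_taken organization_banned
# prints: action taken: organization suspended
```

Assuming `jq` is installed and the response is saved in a file named `notice.json`, you could call it as `describe_kind $(jq -r '.kind.type, (.kind.action.type // empty)' notice.json)`.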

## Example

```bash
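# NOTICE_ID is the notice ID (rvn_...). ANTHROPIC_API_KEY is an Admin API key
# with the read:compliance_review_cases scope.
curl "https://api.anthropic.com/v1/compliance/review/notices/$NOTICE_ID" \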
    -H 'anthropic-version: 2026-10-21' \
    -H "Authorization: Bearer $ANTHROPIC_API_KEY"
```

### Response (200)

```json
{
  "id": "id",
  "case_ids": [
    "string"
  ],
  "created_at": "2019-12-27T18:11:19.117Z",
  "kind": {
    "type": "response_requested"
  },
  "message": "message",
  "organization_id": "organization_id",
  "respond_by": "2019-12-27T18:11:19.117Z",
  "type": "compliance_review_notice"
}
```
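
Because `respond_by` can be null, a client should check for that before comparing it with the current time. The following minimal sketch assumes GNU `date` (for the `-d` flag). The `deadline_status` function and its labels are hypothetical.

```bash
# Hypothetical helper: classify a notice's respond_by value.
# Usage: deadline_status RESPOND_BY [NOW_EPOCH_SECONDS]
# Assumption: GNU date is available to parse the timestamp with -d.
deadline_status() {
  local respond_by=$1 now due
  now=${2:-$(date -u +%s)}

  # A JSON null arrives as the text "null" when extracted with jq -r.
  if [ -z "$respond_by" ] || [ "$respond_by" = null ]; then
    echo "no deadline"
    return 0
  fi

  due=$(date -u -d "$respond_by" +%s)
  if [ "$now" -gt "$due" ]; then
    echo "past due"
  else
    echo "not yet due"
  fi
}

deadline_status "2019-12-27T18:11:19.117Z"  # prints: past due
deadline_status null                        # prints: no deadline
```

A "not yet due" result describes only the notice. It doesn't mean that the cases in `case_ids` still accept responses.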