---
title: Get Service Account
url: https://platform.claude.com/docs/en/api/beta/organization/service_accounts/retrieve
---

# Get Service Account

**GET** `/v1/organizations/service_accounts/{service_account_id}`

**Requires an OAuth access token with the `org:admin` scope**, obtained from `ant auth login --scope org:admin` or through a workload identity federation (WIF) rule. Admin API keys are not accepted. See [Manage WIF with the Admin API](https://platform.claude.com/docs/en/manage-claude/wif-admin-api?sdk=http).

Retrieve a service account by its ID (`svac_...`).

## Path parameters

- `service_account_id: string`

  ID of the service account.
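
The ID is substituted directly into the request path, so a script can reject obviously wrong values before making a call. This minimal sketch checks only the documented `svac_` prefix and assumes nothing else about the ID format; `service_account_url` is a hypothetical helper name.

```bash
# Hypothetical helper: print the retrieve URL for a service account ID.
# Assumption: only the `svac_` prefix is checked; the rest of the ID is opaque.
service_account_url() {
  local id="$1"
  case "$id" in
    svac_?*)
      printf 'https://api.anthropic.com/v1/organizations/service_accounts/%s\n' "$id"
      ;;
    *)
      # Anything else (for example a `user_` ID) is rejected locally.
      echo "not a service account ID: $id" >&2
      return 1
      ;;
  esac
}

service_account_url "svac_01SDCCSbTxrXDpWc1phhtcfK"
```

A passing prefix check does not mean the account exists; only the API response can confirm that.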

## Headers

- `"anthropic-version": optional string`

  The version of the Claude API to use.

  See [API versioning](https://platform.claude.com/docs/en/api/versioning?sdk=http) for details and the version history.

- `"anthropic-beta": optional array of AnthropicBeta`

  One or more beta versions to enable for this request.

  - `string`

  - `"computer-use-2024-10-22"`

  - `"computer-use-2025-01-24"`

  - `"output-128k-2025-02-19"`

  - `"mcp-client-2025-04-04"`

  - `"mcp-client-2025-11-20"`

  - `"dev-full-thinking-2025-05-14"`

  - `"interleaved-thinking-2025-05-14"`

  - `"code-execution-2025-05-22"`

  - `"context-1m-2025-08-07"`

  - `"context-management-2025-06-27"`

  - `"model-context-window-exceeded-2025-08-26"`

  - `"fast-mode-2026-02-01"`

  - `"output-300k-2026-03-24"`

  - `"user-profiles-2026-03-24"`

  - `"user-profiles-2026-08-18"`

  - `"user-profiles-2026-09-04"`

  - `"advisor-tool-2026-03-01"`

  - `"managed-agents-2026-04-01"`

  - `"dreaming-2026-04-21"`

  - `"thinking-token-count-2026-05-13"`

  - `"server-side-fallback-2026-06-01"`

  - `"server-side-fallback-2026-07-01"`

  - `"fallback-credit-2026-06-01"`

  - `"fallback-credit-2026-07-01"`

  - `"agent-memory-2026-07-22"`

  - `"mid-conversation-tool-changes-2026-07-01"`

  - `"compact-2026-01-12"`

  - `"computer-use-2025-11-24"`

  - `"mcp-tunnels-2026-06-22"`

  - `"structured-outputs-2025-11-13"`

  - `"task-budgets-2026-03-13"`

  - `"thinking-display-updates-2026-08-18"`

  - `"mid-conversation-output-config-2026-07-01"`

  - `"thinking-binding-controls-2026-08-01"`

  - `"mid-conversation-system-clear-at-2026-08-21"`

  - `"compact-2026-09-04"`

  - `"inline-tools-2026-09-15"`

  - `"mcp-client-2026-09-15"`

  - `"ce-plugins-2026-09-01"`

  - `"spend-limit-reads-2026-09-26"`

  - `"telemetry-destinations-2026-08-11"`

  - `"webhooks-2026-10-07"`

  - `"admin-user-sign-out-2026-10-08"`

  - `"message-threads-2026-08-12"`

  - `"analytics-usage-cost-2026-08-24"`

  - `"experimental-claude-tag-2026-10-21"`

  - `"admin-ip-allowlist-2026-10-22"`

  - `"ce-claude-code-managed-settings-2026-10-06"`

  - `"ce-connectors-2026-09-16"`

  - `"ce-project-tags-2026-10-09"`

  - `"efs-2026-10-01"`

  - `"google-managed-data-controls-2026-09-01"`

  - `"mcp-client-2026-11-21"`

  - `"platform-efs-attestation-2026-11-05"`

  - `"resumption-2026-10-08"`

  - `"thinking-display-titles-2026-12-01"`

  - `"user-profiles-billing-2026-10-01"`
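
Because `anthropic-beta` accepts an array, a raw HTTP client has to serialize the values into a header. This minimal sketch assumes multiple values are joined with commas in a single header line; `beta_header` is a hypothetical helper, and the two beta names are picked from the list above purely for illustration, not because this endpoint needs them.

```bash
# Hypothetical helper: print an anthropic-beta header line for the given names.
# Assumption: multiple betas are sent as one comma-separated value.
beta_header() {
  # The header is optional, so print nothing when no betas are given.
  [ "$#" -gt 0 ] || return 0
  # "$*" joins the arguments using the first character of IFS.
  local IFS=,
  printf 'anthropic-beta: %s\n' "$*"
}

beta_header "ce-plugins-2026-09-01" "webhooks-2026-10-07"
# anthropic-beta: ce-plugins-2026-09-01,webhooks-2026-10-07
```

The printed line can be passed to `curl` as `-H "$(beta_header ...)"` when at least one beta is requested.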

## Returns

- `BetaServiceAccount object`

  Named non-human identity within the caller's organization.

  A service account is a pure identity: a name plus an organization.
  Authorization lives on the objects that reference it (federation rules).

  - `type: "service_account"`

    default: service_account

  - `id: string`

    Tagged ID (`svac_...`) of the service account.

  - `archived_at: string or null`

    When this service account was archived; `null` if it is not archived.

    format: date-time

  - `archived_by_actor_id: string or null`

    Tagged ID (`user_`/`svac_`) of the actor that archived this service account.

  - `created_at: string`

    When this service account was created.

    format: date-time

  - `created_by_actor_id: string or null`

    Tagged ID (`user_`/`svac_`) of the actor that created this service account.

  - `description: string or null`

    Optional free-text description.

  - `name: string`

    Admin-chosen slug identifier.

  - `organization_role: "admin" or "developer"`

    Org-level role. A token with `org:admin` scope can do only what the service account's roles allow. Rules granting `org:admin` are managed in the Console.

    - `"admin"`

    - `"developer"`

  - `updated_at: string`

    When this service account was last updated.

    format: date-time

  - `updated_by_actor_id: string or null`

    Tagged ID (`user_`/`svac_`) of the actor that last updated this service account.
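
Two of these fields are usually interpreted rather than displayed: `archived_at` signals whether the account is archived, and the prefix of each `*_by_actor_id` value identifies the kind of actor. This minimal sketch assumes the values have already been extracted as plain strings, with JSON `null` rendered as the text `null`; the helper names and the labels they print are hypothetical.

```bash
# Hypothetical helper: map an archived_at value to a label.
# Assumption: JSON null arrives as the literal string "null" (or empty).
account_state() {
  case "$1" in
    null|"") echo "not_archived" ;;
    *)       echo "archived" ;;
  esac
}

# Hypothetical helper: classify a *_by_actor_id value by its tag prefix.
actor_kind() {
  case "$1" in
    user_*)  echo "user" ;;
    svac_*)  echo "service_account" ;;
    null|"") echo "none" ;;
    *)       echo "unknown" ;;  # any prefix not documented on this page
  esac
}

account_state "2019-12-27T18:11:19.117Z"    # archived
actor_kind "svac_01SDCCSbTxrXDpWc1phhtcfK"  # service_account
```

With `jq` installed, `jq -r '.archived_at'` extracts the field in this form, printing `null` when it is unset.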

## Example

```bash
curl https://api.anthropic.com/v1/organizations/service_accounts/$SERVICE_ACCOUNT_ID \
    -H 'anthropic-version: 2026-10-21' \
    -H "Authorization: Bearer $ANTHROPIC_API_KEY"
```

### Response (200)

```json
{
  "id": "svac_01SDCCSbTxrXDpWc1phhtcfK",
  "archived_at": "2019-12-27T18:11:19.117Z",
  "archived_by_actor_id": "archived_by_actor_id",
  "created_at": "2024-10-30T23:58:27.427722Z",
  "created_by_actor_id": "created_by_actor_id",
  "description": "description",
  "name": "ci-deploy-bot",
  "organization_role": "admin",
  "type": "service_account",
  "updated_at": "2024-10-30T23:58:27.427722Z",
  "updated_by_actor_id": "updated_by_actor_id"
}
```
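
In a script, plain `curl` exits successfully even when the server returns an HTTP error, so an error body can be mistaken for a service account. This minimal sketch wraps the request so that HTTP errors and a missing token produce a non-zero exit status; `get_service_account` is a hypothetical helper and `OAUTH_ACCESS_TOKEN` is an assumed variable name for an `org:admin` OAuth access token.

```bash
# Hypothetical helper: print the service account JSON for the given ID.
# Assumption: OAUTH_ACCESS_TOKEN holds an OAuth token with the org:admin scope.
get_service_account() {
  # ${var:?msg} aborts with msg when the value is unset or empty.
  local id="${1:?pass a service account ID}"
  local token="${OAUTH_ACCESS_TOKEN:?set an OAuth access token}"

  # --fail returns a non-zero status on HTTP 400 and above;
  # --silent --show-error hides the progress meter but keeps error messages.
  curl --silent --show-error --fail \
    "https://api.anthropic.com/v1/organizations/service_accounts/${id}" \
    -H 'anthropic-version: 2026-10-21' \
    -H "Authorization: Bearer ${token}"
}
```

With `jq` installed, `get_service_account "$SERVICE_ACCOUNT_ID" | jq -r '.organization_role'` prints the role from the response.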