---
title: Get Service Account Workspace Member
url: https://platform.claude.com/docs/en/api/beta/organization/workspaces/service_accounts/retrieve
---

# Get Service Account Workspace Member

**GET** `/v1/organizations/workspaces/{workspace_id}/service_accounts/{service_account_id}`

**Requires an OAuth access token with the `org:admin` scope**, obtained from `ant auth login --scope org:admin` or through a workload identity federation (WIF) rule. Admin API keys are not accepted. See [Manage WIF with the Admin API](https://platform.claude.com/docs/en/manage-claude/wif-admin-api?sdk=http).

Retrieve a service account's membership in a workspace.

Returns the membership record, including the service account's
`workspace_role` in this workspace. For the default workspace, the endpoint
returns the implicit membership (`implicit: true`) when no explicit
membership exists, and otherwise returns the explicit membership with its
assigned role. A request for an archived workspace returns 400, and a
request for an archived service account returns 404.
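
A caller usually needs to branch on these outcomes. The following is a minimal sketch that maps a status code to a message; `describe_status` and its messages are hypothetical, and it assumes that 400 and 404 can have causes other than archiving.

```bash
# Hypothetical helper: turn an HTTP status code from this endpoint into a message.
describe_status() {
  case "$1" in
    200) echo "membership returned" ;;
    # Assumption: archiving is one possible cause of 400 and 404, not the only one.
    400) echo "bad request (for example, the workspace is archived)" ;;
    404) echo "not found (for example, the service account is archived)" ;;
    # Any other code is reported as-is.
    *)   echo "unhandled status: $1" ;;
  esac
}

describe_status 404
```

To obtain the code from a real request, add `-s -o body.json -w '%{http_code}'` to the `curl` command: the body is saved to `body.json` (an arbitrary file name) and only the status code is printed.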

## Path parameters

- `workspace_id: string`

  ID of the workspace.

- `service_account_id: string`

  ID of the service account.
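
Both IDs are substituted directly into the request path. This minimal sketch builds the URL and rejects swapped or malformed arguments, assuming the path parameters use the same tagged forms (`wrkspc_...`, `svac_...`) as the response fields. The `member_url` function and the sample IDs are hypothetical.

```bash
# Hypothetical helper: print the request URL for a workspace ID and a service account ID.
member_url() {
  # Assumption: path IDs carry the same prefixes as the IDs in the response.
  case "$1" in
    wrkspc_*) ;;
    *) echo "expected a wrkspc_ ID, got: $1" >&2; return 1 ;;
  esac
  case "$2" in
    svac_*) ;;
    *) echo "expected a svac_ ID, got: $2" >&2; return 1 ;;
  esac
  printf 'https://api.anthropic.com/v1/organizations/workspaces/%s/service_accounts/%s\n' "$1" "$2"
}

# Placeholder IDs, for illustration only.
member_url wrkspc_example svac_example
```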

## Headers

- `"anthropic-version": optional string`

  The version of the Claude API you want to use.

  For details, see [versioning and version history](https://platform.claude.com/docs/en/api/versioning?sdk=http).

- `"anthropic-beta": optional array of AnthropicBeta`

  Optional header to specify the beta version(s) you want to use.

  - `string`

  - `"computer-use-2024-10-22"`

  - `"computer-use-2025-01-24"`

  - `"output-128k-2025-02-19"`

  - `"mcp-client-2025-04-04"`

  - `"mcp-client-2025-11-20"`

  - `"dev-full-thinking-2025-05-14"`

  - `"interleaved-thinking-2025-05-14"`

  - `"code-execution-2025-05-22"`

  - `"context-1m-2025-08-07"`

  - `"context-management-2025-06-27"`

  - `"model-context-window-exceeded-2025-08-26"`

  - `"fast-mode-2026-02-01"`

  - `"output-300k-2026-03-24"`

  - `"user-profiles-2026-03-24"`

  - `"user-profiles-2026-08-18"`

  - `"user-profiles-2026-09-04"`

  - `"advisor-tool-2026-03-01"`

  - `"managed-agents-2026-04-01"`

  - `"dreaming-2026-04-21"`

  - `"thinking-token-count-2026-05-13"`

  - `"server-side-fallback-2026-06-01"`

  - `"server-side-fallback-2026-07-01"`

  - `"fallback-credit-2026-06-01"`

  - `"fallback-credit-2026-07-01"`

  - `"agent-memory-2026-07-22"`

  - `"mid-conversation-tool-changes-2026-07-01"`

  - `"compact-2026-01-12"`

  - `"computer-use-2025-11-24"`

  - `"mcp-tunnels-2026-06-22"`

  - `"structured-outputs-2025-11-13"`

  - `"task-budgets-2026-03-13"`

  - `"thinking-display-updates-2026-08-18"`

  - `"mid-conversation-output-config-2026-07-01"`

  - `"thinking-binding-controls-2026-08-01"`

  - `"mid-conversation-system-clear-at-2026-08-21"`

  - `"compact-2026-09-04"`

  - `"inline-tools-2026-09-15"`

  - `"mcp-client-2026-09-15"`

  - `"ce-plugins-2026-09-01"`

  - `"spend-limit-reads-2026-09-26"`

  - `"telemetry-destinations-2026-08-11"`

  - `"webhooks-2026-10-07"`

  - `"admin-user-sign-out-2026-10-08"`

  - `"message-threads-2026-08-12"`

  - `"analytics-usage-cost-2026-08-24"`

  - `"experimental-claude-tag-2026-10-21"`

  - `"admin-ip-allowlist-2026-10-22"`

  - `"ce-claude-code-managed-settings-2026-10-06"`

  - `"ce-connectors-2026-09-16"`

  - `"ce-project-tags-2026-10-09"`

  - `"efs-2026-10-01"`

  - `"google-managed-data-controls-2026-09-01"`

  - `"mcp-client-2026-11-21"`

  - `"platform-efs-attestation-2026-11-05"`

  - `"resumption-2026-10-08"`

  - `"thinking-display-titles-2026-12-01"`

  - `"user-profiles-billing-2026-10-01"`
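
Because `anthropic-beta` is typed as an array, several values may need to be sent at once. A minimal sketch, assuming they are joined with commas into a single header; `beta_header` is a hypothetical helper, and the two values are taken from the list only for illustration, not because this endpoint needs them.

```bash
# Hypothetical helper: build one anthropic-beta header line from its arguments.
beta_header() {
  # Assumption: multiple beta values are comma-separated.
  # The subshell keeps the IFS change from leaking; "$*" joins arguments with IFS.
  ( IFS=,; printf 'anthropic-beta: %s\n' "$*" )
}

beta_header context-1m-2025-08-07 compact-2026-01-12
```

The result can be passed to `curl` as `-H "$(beta_header context-1m-2025-08-07)"`.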

## Returns

- `BetaServiceAccountWorkspaceMember object`

  - `type: "service_account_workspace_member"`

    default: `service_account_workspace_member`

  - `created_by_actor_id: string or null`

    Tagged ID (`user_...`/`svac_...`) of the actor who created this membership.

  - `implicit: boolean or null`

    `true` when this is the implicit default-workspace membership, which every service account has when no explicit membership exists. Implicit memberships have the `workspace_user` role and cannot be removed.

  - `service_account_id: string`

    Tagged service account ID (`svac_...`).

  - `workspace_id: string`

    Tagged workspace ID (`wrkspc_...`).

  - `workspace_role: BetaWorkspaceRole`

    Role of the service account in this workspace. Service accounts cannot hold the `workspace_billing` role, although it is one of the `BetaWorkspaceRole` values.

    - `"workspace_admin"`

    - `"workspace_billing"`

    - `"workspace_developer"`

    - `"workspace_restricted_developer"`

    - `"workspace_user"`
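
The `implicit` and `workspace_role` fields constrain each other: an implicit membership always has the `workspace_user` role, and a service account never has `workspace_billing`. A minimal sketch of those two rules follows. The `classify_membership` function and its output labels are hypothetical.

```bash
# Hypothetical helper. Arguments: the implicit field (true, false, or null)
# and the workspace_role field, both as plain strings.
classify_membership() {
  if [ "$2" = "workspace_billing" ]; then
    # Service accounts cannot hold this role.
    echo "inconsistent"
  elif [ "$1" = "true" ] && [ "$2" != "workspace_user" ]; then
    # Implicit memberships must have the workspace_user role.
    echo "inconsistent"
  elif [ "$1" = "true" ]; then
    echo "implicit"
  elif [ "$1" = "false" ]; then
    echo "explicit"
  else
    # The implicit field can also be null.
    echo "null"
  fi
}

classify_membership true workspace_user
```

If `jq` is available, the arguments can be read from a saved response body with `jq -r '.implicit'` and `jq -r '.workspace_role'`.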

## Example

```bash
curl https://api.anthropic.com/v1/organizations/workspaces/$WORKSPACE_ID/service_accounts/$SERVICE_ACCOUNT_ID \
    -H 'anthropic-version: 2026-10-21' \
    -H "Authorization: Bearer $ANTHROPIC_API_KEY"
```

### Response (200)

```json
{
  "created_by_actor_id": "created_by_actor_id",
  "implicit": true,
  "service_account_id": "service_account_id",
  "type": "service_account_workspace_member",
  "workspace_id": "workspace_id",
  "workspace_role": "workspace_admin"
}
```