---
title: Get Session (Amazon Bedrock)
url: https://platform.claude.com/docs/en/api/beta/bedrock/sessions/retrieve
---

# Get Session (Amazon Bedrock)

**GET** `/anthropic/v1/sessions/{session_id}`

Retrieves a Managed Agents session on Amazon Bedrock by its ID.

## Path parameters

- `session_id: string`

  Unique identifier of the session to retrieve.
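
A client can catch a malformed ID before sending a request. The minimal sketch here checks the ID against the `maxLength` and `pattern` constraints documented for the returned `id` field. The helper name `session_path` and the sample ID are hypothetical.

```python
import re

# Constraints copied from the returned `id` field.
SESSION_ID_PATTERN = re.compile(r"^sesn_(local_)?01[1-9A-HJ-NP-Za-km-z]{22,}$")
SESSION_ID_MAX_LENGTH = 64


def session_path(session_id: str) -> str:
    """Hypothetical helper: validate an ID and return the request path."""
    if len(session_id) > SESSION_ID_MAX_LENGTH:
        raise ValueError("session_id is longer than 64 characters")
    # fullmatch requires the entire string to match the pattern.
    if not SESSION_ID_PATTERN.fullmatch(session_id):
        raise ValueError(f"malformed session_id: {session_id!r}")
    # The pattern admits only URL-safe characters, so no escaping is needed.
    return f"/anthropic/v1/sessions/{session_id}"


# Made-up ID that fits the pattern; it does not refer to a real session.
example_path = session_path("sesn_01" + "A" * 22)
```

Passing this check only shows that the ID is well formed, not that the session exists.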

## Headers

- `"anthropic-version": optional string`

  The version of the Claude API you want to use.

  Read more about [versioning and our version history](https://platform.claude.com/docs/en/api/versioning?sdk=http).

- `"anthropic-beta": optional array of AnthropicBeta`

  This endpoint is in beta. Although the header is typed as optional, requests must include `managed-agents-2026-04-01` in it.

  - `string`

  - `"computer-use-2024-10-22"`

  - `"computer-use-2025-01-24"`

  - `"output-128k-2025-02-19"`

  - `"mcp-client-2025-04-04"`

  - `"mcp-client-2025-11-20"`

  - `"dev-full-thinking-2025-05-14"`

  - `"interleaved-thinking-2025-05-14"`

  - `"code-execution-2025-05-22"`

  - `"context-1m-2025-08-07"`

  - `"context-management-2025-06-27"`

  - `"model-context-window-exceeded-2025-08-26"`

  - `"fast-mode-2026-02-01"`

  - `"output-300k-2026-03-24"`

  - `"user-profiles-2026-03-24"`

  - `"user-profiles-2026-08-18"`

  - `"user-profiles-2026-09-04"`

  - `"advisor-tool-2026-03-01"`

  - `"managed-agents-2026-04-01"`

  - `"dreaming-2026-04-21"`

  - `"thinking-token-count-2026-05-13"`

  - `"server-side-fallback-2026-06-01"`

  - `"server-side-fallback-2026-07-01"`

  - `"fallback-credit-2026-06-01"`

  - `"fallback-credit-2026-07-01"`

  - `"agent-memory-2026-07-22"`

  - `"mid-conversation-tool-changes-2026-07-01"`

  - `"compact-2026-01-12"`

  - `"computer-use-2025-11-24"`

  - `"mcp-tunnels-2026-06-22"`

  - `"structured-outputs-2025-11-13"`

  - `"task-budgets-2026-03-13"`

  - `"thinking-display-updates-2026-08-18"`

  - `"mid-conversation-output-config-2026-07-01"`

  - `"thinking-binding-controls-2026-08-01"`

  - `"mid-conversation-system-clear-at-2026-08-21"`

  - `"compact-2026-09-04"`

  - `"inline-tools-2026-09-15"`

  - `"mcp-client-2026-09-15"`

  - `"ce-plugins-2026-09-01"`

  - `"spend-limit-reads-2026-09-26"`

  - `"telemetry-destinations-2026-08-11"`

  - `"webhooks-2026-10-07"`

  - `"admin-user-sign-out-2026-10-08"`

  - `"message-threads-2026-08-12"`

  - `"analytics-usage-cost-2026-08-24"`

  - `"experimental-claude-tag-2026-10-21"`

  - `"admin-ip-allowlist-2026-10-22"`

  - `"ce-claude-code-managed-settings-2026-10-06"`

  - `"ce-connectors-2026-09-16"`

  - `"ce-project-tags-2026-10-09"`

  - `"efs-2026-10-01"`

  - `"google-managed-data-controls-2026-09-01"`

  - `"mcp-client-2026-11-21"`

  - `"platform-efs-attestation-2026-11-05"`

  - `"resumption-2026-10-08"`

  - `"thinking-display-titles-2026-12-01"`

  - `"user-profiles-billing-2026-10-01"`
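
The path and headers above can be combined into a request roughly as follows. This is a sketch that builds the request without sending it. The helper name `build_get_session_request` is hypothetical. The base URL and the `2026-10-21` version value follow the example below, and multiple beta values are joined with commas. Authentication is omitted here; the example below signs the request with AWS SigV4.

```python
import urllib.request
from urllib.parse import quote

# This endpoint requires this beta value on every request.
REQUIRED_BETA = "managed-agents-2026-04-01"


def build_get_session_request(
    base_url: str,
    session_id: str,
    extra_betas: tuple = (),
    api_version: str = "2026-10-21",
) -> urllib.request.Request:
    """Hypothetical helper: build (but do not send) the GET request."""
    # dict.fromkeys removes duplicates while keeping the required beta first.
    betas = list(dict.fromkeys([REQUIRED_BETA, *extra_betas]))
    headers = {
        "anthropic-version": api_version,
        # Multiple betas are sent as one comma-separated value.
        "anthropic-beta": ",".join(betas),
    }
    path = f"/anthropic/v1/sessions/{quote(session_id, safe='')}"
    return urllib.request.Request(
        base_url.rstrip("/") + path, headers=headers, method="GET"
    )


# Example Region and hypothetical session ID; sign with AWS SigV4 before sending.
request = build_get_session_request(
    "https://bedrock.us-east-1.amazonaws.com/",
    "sesn_01" + "A" * 22,
    extra_betas=("agent-memory-2026-07-22",),
)
```

Adding the required beta inside the helper means a caller that passes its own beta list cannot drop it by accident.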

## Returns
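
Many response fields are unions distinguished by a `type` field, such as the entries of `agent.tools`. As a minimal sketch of reading one, the code here looks up a tool's permission policy in a decoded JSON entry. It assumes that an entry in `configs` overrides the toolset's `default_config`, which the schema does not state explicitly. The helper name `effective_policy` and the sample data are hypothetical.

```python
from typing import Optional

# Toolset types that carry both `configs` and `default_config`.
TOOLSET_TYPES = {"agent_toolset_20260401", "mcp_toolset", "memory_toolset_20261030"}


def effective_policy(tool: dict, name: str) -> Optional[str]:
    """Hypothetical helper: policy type for `name`, or None if unavailable."""
    if tool["type"] == "custom":
        if tool["name"] != name:
            return None
        # An absent policy on a custom tool means always_allow.
        return tool.get("permission_policy", {"type": "always_allow"})["type"]
    if tool["type"] in TOOLSET_TYPES:
        # Assumption: a per-tool config takes precedence over default_config.
        config = next(
            (c for c in tool["configs"] if c["name"] == name),
            tool["default_config"],
        )
        # A disabled tool has no effective policy.
        return config["permission_policy"]["type"] if config["enabled"] else None
    raise ValueError(f"unrecognized tool type: {tool['type']!r}")


# Made-up entries shaped like items of `agent.tools`.
toolset = {
    "type": "agent_toolset_20260401",
    "configs": [
        {"type": "bash", "name": "bash", "enabled": True,
         "permission_policy": {"type": "always_ask"}},
        {"type": "write", "name": "write", "enabled": False,
         "permission_policy": {"type": "always_allow"}},
    ],
    "default_config": {"enabled": True, "permission_policy": {"type": "auto"}},
}
custom_tool = {
    "type": "custom",
    "name": "lookup_order",
    "description": "Example custom tool",
    "input_schema": {"type": "object"},
}

policies = {name: effective_policy(toolset, name) for name in ("bash", "write", "grep")}
```

Raising on an unrecognized `type` makes a newly added variant visible instead of silently assigning it a default policy.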

- `BetaManagedAgentsBedrockSession object`

  A Managed Agents `session` on Amazon Bedrock.

  - `type: "session"`

  - `id: string`

    Unique identifier of the session.

    maxLength: 64, pattern: `^sesn_(local_)?01[1-9A-HJ-NP-Za-km-z]{22,}$`

  - `agent: BetaManagedAgentsBedrockSessionAgent`

    The session's copy of its agent.

    - `type: "agent"`

    - `id: string`

      Unique identifier of the agent.

    - `description: string or null`

      Description of what the agent does. Null if unset.

    - `mcp_servers: array of BetaManagedAgentsGatewayMCPServer`

      MCP servers the agent connects to.

      - `BetaManagedAgentsAWSAgentCoreGatewayMCPServer object`

        MCP server connection through an Amazon Bedrock AgentCore gateway, as returned in API responses.

        - `type: "aws_agentcore_gateway"`

        - `gateway_arn: string`

          ARN of the gateway.

        - `name: string`

          Unique name of this server, referenced by `mcp_toolset` configurations.

    - `model: BetaManagedAgentsModelConfig`

      Model the agent uses.

      - `id: BetaManagedAgentsModel`

        The model that powers the agent.

        See [models](https://docs.anthropic.com/en/docs/models-overview) for additional details and options.

        - `"claude-opus-5-6"`

          Powerful intelligence for coding, knowledge work, and long-running agents

        - `"claude-sonnet-5-6"`

          Efficient model for coding and agents

        - `"claude-fable-5-2"`

          Built for the most ambitious work in coding, enterprise workflows, and the sciences

        - `"claude-haiku-5-5"`

          Fastest model for high-volume, real-time tasks

        - `"claude-sonnet-5-5"`

          Efficient model for coding and agents

        - `"claude-opus-5-5"`

          Powerful intelligence for coding, knowledge work, and long-running agents

        - `"claude-fable-5-1"`

          Frontier intelligence for ambitious tasks across coding, scientific discovery, and enterprise workflows

        - `"claude-sonnet-5"`

          Efficient model for coding and agents

        - `"claude-fable-5"`

          Next generation of intelligence for the hardest knowledge work and coding problems

        - `"claude-opus-5"`

          Powerful intelligence for long-running agents and coding

        - `"claude-opus-4-8"`

          Powerful intelligence for long-running agents and coding

        - `"claude-opus-4-7"`

          Powerful intelligence for long-running agents and coding

        - `"claude-opus-4-6"`

          Powerful intelligence for long-running agents and coding

        - `"claude-sonnet-4-6"`

          Best combination of speed and intelligence

        - `"claude-haiku-4-5"`

        - `"claude-haiku-4-5-20251001"`

        - `"claude-opus-4-5"`

          **Deprecated**: Will reach end-of-life on January 22, 2027. Please migrate to claude-opus-5-5. Visit https://docs.anthropic.com/en/docs/resources/model-deprecations for more information.

          Powerful intelligence for long-running agents and coding

        - `"claude-opus-4-5-20251101"`

          **Deprecated**: Will reach end-of-life on January 22, 2027. Please migrate to claude-opus-5-5. Visit https://docs.anthropic.com/en/docs/resources/model-deprecations for more information.

          Powerful intelligence for long-running agents and coding

        - `string`

      - `effort: optional BetaManagedAgentsEffortLow or BetaManagedAgentsEffortMedium or BetaManagedAgentsEffortHigh or 2 more`

        How hard Claude works on each inference call. An object whose `type` is one of `low`, `medium`, `high`, `xhigh`, or `max`. Always present; when not supplied, it is resolved to the per-model default at save time.

        - `BetaManagedAgentsEffortLow object`

          Low effort. Favors latency over reasoning depth.

          - `type: "low"`

        - `BetaManagedAgentsEffortMedium object`

          Medium effort. Balances latency and reasoning depth.

          - `type: "medium"`

        - `BetaManagedAgentsEffortHigh object`

          High effort. Favors reasoning depth.

          - `type: "high"`

        - `BetaManagedAgentsEffortXHigh object`

          Extra-high effort. Not all models accept this level.

          - `type: "xhigh"`

        - `BetaManagedAgentsEffortMax object`

          Maximum effort. Favors reasoning depth over latency.

          - `type: "max"`

      - `inference_geo: optional string`

        Geographic region for model inference. When unset, requests fall back to the workspace's `default_inference_geo`.

      - `speed: optional "standard" or "fast"`

        Inference speed mode. `fast` provides significantly faster output token generation at premium pricing. Defaults to `standard`. Not all models support `fast`; invalid combinations are rejected at create time.

        - `"standard"`

        - `"fast"`

    - `multiagent: BetaManagedAgentsBedrockSessionMultiagent or null`

      Resolved multiagent orchestration configuration. Null when the agent is single-threaded.

      - `BetaManagedAgentsBedrockSessionMultiagentCoordinator object`

        Resolved coordinator topology with full agent definitions for each roster member.

        - `type: "coordinator"`

        - `agents: array of BetaManagedAgentsBedrockSessionRosterEntry`

          Full `agent` definitions the coordinator may spawn as session threads.

          - `BetaManagedAgentsBedrockSessionThreadAgent object`

            Resolved `agent` definition for a single `session_thread` on Amazon Bedrock. Snapshot of the agent at thread creation time. The multiagent roster is not repeated here; read it from the session's `agent`.

            - `type: "agent"`

            - `id: string`

              Unique identifier of the agent.

            - `description: string or null`

              Description of what the agent does. Null if unset.

            - `mcp_servers: array of BetaManagedAgentsGatewayMCPServer`

              MCP servers the agent connects to.

              - `BetaManagedAgentsAWSAgentCoreGatewayMCPServer object`

                MCP server connection through an Amazon Bedrock AgentCore gateway, as returned in API responses.

            - `model: BetaManagedAgentsModelConfig`

              Model the agent uses.

            - `name: string`

              Human-readable name of the agent.

            - `skills: array of BetaManagedAgentsSandboxSkill`

              Folders of skills available to the agent, with the `{session_id}` placeholder filled in (except in `s3_uri`, where it is returned as written).

              - `BetaManagedAgentsSandboxPathSkill object`

                A folder in the session's sandbox that contains skills, as returned in API responses.

                - `type: "sandbox_path"`

                - `path: string`

                  Absolute path of the folder.

              - `BetaManagedAgentsS3MountSkill object`

                An S3 folder that contains skills, as returned in API responses.

                - `type: "s3_mount"`

                - `mount_path: string`

                  Where the folder is mounted in the sandbox.

                - `region: string`

                  AWS Region of the bucket.

                - `s3_uri: string`

                  The S3 folder, with exactly one trailing `/`. `{session_id}` is returned as written.

            - `system: string or null`

              System prompt. Null if unset.

            - `tools: array of BetaManagedAgentsBedrockAgentTool`

              Tool configurations available to the agent.

              - `BetaManagedAgentsAgentToolset20260401 object`

                - `type: "agent_toolset_20260401"`

                - `configs: array of BetaManagedAgentsAgentToolConfig`

                  - `BetaManagedAgentsBashToolConfig object`

                    Configuration for the bash tool.

                    - `type: "bash"`

                    - `enabled: boolean`

                    - `name: "bash"`

                    - `permission_policy: BetaManagedAgentsAlwaysAllowPolicy or BetaManagedAgentsAlwaysAskPolicy or BetaManagedAgentsAutoPolicy`

                      Permission policy for tool execution.

                      - `BetaManagedAgentsAlwaysAllowPolicy object`

                        Tool calls are automatically approved without user confirmation.

                        - `type: "always_allow"`

                      - `BetaManagedAgentsAlwaysAskPolicy object`

                        Tool calls require user confirmation before execution.

                        - `type: "always_ask"`

                      - `BetaManagedAgentsAutoPolicy object`

                        The server evaluates each tool call individually, using the tool, its input, and the session content so far to judge whether the call is safe to execute or high-risk. Calls judged safe evaluate to allow, and calls judged high-risk evaluate to deny. When the server cannot reach a judgment, the call evaluates to ask or, for some causes, to deny (for example, when the organization is out of credits or has reached a spend limit).

                        - `type: "auto"`

                  - `BetaManagedAgentsEditToolConfig object`

                    Configuration for the edit tool.

                    - `type: "edit"`

                    - `enabled: boolean`

                    - `name: "edit"`

                    - `permission_policy: BetaManagedAgentsAlwaysAllowPolicy or BetaManagedAgentsAlwaysAskPolicy or BetaManagedAgentsAutoPolicy`

                      Permission policy for tool execution.

                      - `BetaManagedAgentsAlwaysAllowPolicy object`

                        Tool calls are automatically approved without user confirmation.

                      - `BetaManagedAgentsAlwaysAskPolicy object`

                        Tool calls require user confirmation before execution.

                      - `BetaManagedAgentsAutoPolicy object`

                        The server evaluates each tool call individually, using the tool, its input, and the session content so far to judge whether the call is safe to execute or high-risk. Calls judged safe evaluate to allow, and calls judged high-risk evaluate to deny. When the server cannot reach a judgment, the call evaluates to ask or, for some causes, to deny (for example, when the organization is out of credits or has reached a spend limit).

                  - `BetaManagedAgentsReadToolConfig object`

                    Configuration for the read tool.

                    - `type: "read"`

                    - `enabled: boolean`

                    - `name: "read"`

                    - `permission_policy: BetaManagedAgentsAlwaysAllowPolicy or BetaManagedAgentsAlwaysAskPolicy or BetaManagedAgentsAutoPolicy`

                      Permission policy for tool execution.

                      - `BetaManagedAgentsAlwaysAllowPolicy object`

                        Tool calls are automatically approved without user confirmation.

                      - `BetaManagedAgentsAlwaysAskPolicy object`

                        Tool calls require user confirmation before execution.

                      - `BetaManagedAgentsAutoPolicy object`

                        The server evaluates each tool call individually, using the tool, its input, and the session content so far to judge whether the call is safe to execute or high-risk. Calls judged safe evaluate to allow, and calls judged high-risk evaluate to deny. When the server cannot reach a judgment, the call evaluates to ask or, for some causes, to deny (for example, when the organization is out of credits or has reached a spend limit).

                  - `BetaManagedAgentsWriteToolConfig object`

                    Configuration for the write tool.

                    - `type: "write"`

                    - `enabled: boolean`

                    - `name: "write"`

                    - `permission_policy: BetaManagedAgentsAlwaysAllowPolicy or BetaManagedAgentsAlwaysAskPolicy or BetaManagedAgentsAutoPolicy`

                      Permission policy for tool execution.

                      - `BetaManagedAgentsAlwaysAllowPolicy object`

                        Tool calls are automatically approved without user confirmation.

                      - `BetaManagedAgentsAlwaysAskPolicy object`

                        Tool calls require user confirmation before execution.

                      - `BetaManagedAgentsAutoPolicy object`

                        The server evaluates each tool call individually, using the tool, its input, and the session content so far to judge whether the call is safe to execute or high-risk. Calls judged safe evaluate to allow, and calls judged high-risk evaluate to deny. When the server cannot reach a judgment, the call evaluates to ask or, for some causes, to deny (for example, when the organization is out of credits or has reached a spend limit).

                  - `BetaManagedAgentsGlobToolConfig object`

                    Configuration for the glob tool.

                    - `type: "glob"`

                    - `enabled: boolean`

                    - `name: "glob"`

                    - `permission_policy: BetaManagedAgentsAlwaysAllowPolicy or BetaManagedAgentsAlwaysAskPolicy or BetaManagedAgentsAutoPolicy`

                      Permission policy for tool execution.

                      - `BetaManagedAgentsAlwaysAllowPolicy object`

                        Tool calls are automatically approved without user confirmation.

                      - `BetaManagedAgentsAlwaysAskPolicy object`

                        Tool calls require user confirmation before execution.

                      - `BetaManagedAgentsAutoPolicy object`

                        The server evaluates each tool call individually, using the tool, its input, and the session content so far to judge whether the call is safe to execute or high-risk. Calls judged safe evaluate to allow, and calls judged high-risk evaluate to deny. When the server cannot reach a judgment, the call evaluates to ask or, for some causes, to deny (for example, when the organization is out of credits or has reached a spend limit).

                  - `BetaManagedAgentsGrepToolConfig object`

                    Configuration for the grep tool.

                    - `type: "grep"`

                    - `enabled: boolean`

                    - `name: "grep"`

                    - `permission_policy: BetaManagedAgentsAlwaysAllowPolicy or BetaManagedAgentsAlwaysAskPolicy or BetaManagedAgentsAutoPolicy`

                      Permission policy for tool execution.

                      - `BetaManagedAgentsAlwaysAllowPolicy object`

                        Tool calls are automatically approved without user confirmation.

                      - `BetaManagedAgentsAlwaysAskPolicy object`

                        Tool calls require user confirmation before execution.

                      - `BetaManagedAgentsAutoPolicy object`

                        The server evaluates each tool call individually, using the tool, its input, and the session content so far to judge whether the call is safe to execute or high-risk. Calls judged safe evaluate to allow, and calls judged high-risk evaluate to deny. When the server cannot reach a judgment, the call evaluates to ask or, for some causes, to deny (for example, when the organization is out of credits or has reached a spend limit).

                  - `BetaManagedAgentsWebFetchToolConfig object`

                    Configuration for the `web_fetch` tool.

                    - `type: "web_fetch"`

                    - `enabled: boolean`

                    - `name: "web_fetch"`

                    - `permission_policy: BetaManagedAgentsAlwaysAllowPolicy or BetaManagedAgentsAlwaysAskPolicy or BetaManagedAgentsAutoPolicy`

                      Permission policy for tool execution.

                      - `BetaManagedAgentsAlwaysAllowPolicy object`

                        Tool calls are automatically approved without user confirmation.

                      - `BetaManagedAgentsAlwaysAskPolicy object`

                        Tool calls require user confirmation before execution.

                      - `BetaManagedAgentsAutoPolicy object`

                        The server evaluates each tool call individually, using the tool, its input, and the session content so far to judge whether the call is safe to execute or high-risk. Calls judged safe evaluate to allow, and calls judged high-risk evaluate to deny. When the server cannot reach a judgment, the call evaluates to ask or, for some causes, to deny (for example, when the organization is out of credits or has reached a spend limit).

                    - `url_sources: BetaManagedAgentsWebFetchURLSources or null`

                      Which sources contribute URLs the tool may fetch, always in the object form. Null when not set, which allows every source.

                      - `client_tool_results: BetaManagedAgentsWebFetchURLSourceToolFilter or null`

                        Which custom tools' results contribute URLs that may be fetched. Null when not set, which allows every custom tool's results.

                        - `BetaManagedAgentsWebFetchURLSourceAll object`

                          Every URL from this source may be fetched. This is the default.

                          - `type: "all"`

                        - `BetaManagedAgentsWebFetchURLSourceNone object`

                          This source contributes no URLs that may be fetched.

                          - `type: "none"`

                        - `BetaManagedAgentsWebFetchURLSourceOnly object`

                          Only the named tools' results contribute URLs that may be fetched.

                          - `type: "only"`

                          - `tools: array of BetaManagedAgentsWebFetchURLSourceToolReference`

                            The tools whose results contribute. Between 1 and 128 entries, each with a unique name. An empty list is rejected; use `"none"` to exclude every tool's results.

                            - `type: "tool_reference"`

                              Must be "tool_reference".

                            - `name: string`

                              Name of the tool. Matched exactly, so the comparison is case-sensitive.

                              minLength: 1, maxLength: 128

                        - `BetaManagedAgentsWebFetchURLSourceExcept object`

                          Every tool's results contribute URLs that may be fetched, except the named tools' results.

                          - `type: "except"`

                          - `tools: array of BetaManagedAgentsWebFetchURLSourceToolReference`

                            The tools whose results do not contribute. Between 1 and 128 entries, each with a unique name. An empty list is rejected; use `"all"` to include every tool's results.

                            - `type: "tool_reference"`

                              Must be "tool_reference".

                            - `name: string`

                              Name of the tool. Matched exactly, so the comparison is case-sensitive.

                              minLength: 1, maxLength: 128

                      - `server_tool_results: BetaManagedAgentsWebFetchURLSourceToolFilter or null`

                        Which of the `web_search` and `web_fetch` tools' results contribute URLs that may be fetched. Null when not set, which allows both.

                      - `user_input: BetaManagedAgentsWebFetchURLSourceUserInput or null`

                        Whether URLs in the text of user messages may be fetched. Null when not set, which allows them.

                        - `BetaManagedAgentsWebFetchURLSourceAll object`

                          Every URL from this source may be fetched. This is the default.

                        - `BetaManagedAgentsWebFetchURLSourceNone object`

                          This source contributes no URLs that may be fetched.

                    - `allowed_domains: optional array of string`

                    - `blocked_domains: optional array of string`

                    - `max_content_tokens: optional number or null`

                      format: int32

                  - `BetaManagedAgentsWebSearchToolConfig object`

                    Configuration for the `web_search` tool.

                    - `type: "web_search"`

                    - `enabled: boolean`

                    - `name: "web_search"`

                    - `permission_policy: BetaManagedAgentsAlwaysAllowPolicy or BetaManagedAgentsAlwaysAskPolicy or BetaManagedAgentsAutoPolicy`

                      Permission policy for tool execution.

                      - `BetaManagedAgentsAlwaysAllowPolicy object`

                        Tool calls are automatically approved without user confirmation.

                      - `BetaManagedAgentsAlwaysAskPolicy object`

                        Tool calls require user confirmation before execution.

                      - `BetaManagedAgentsAutoPolicy object`

                        The server evaluates each tool call individually, using the tool, its input, and the session content so far to judge whether the call is safe to execute or high-risk. Calls judged safe evaluate to allow, and calls judged high-risk evaluate to deny. When the server cannot reach a judgment, the call evaluates to ask or, for some causes, to deny (for example, when the organization is out of credits or has reached a spend limit).

                    - `allowed_domains: optional array of string`

                    - `blocked_domains: optional array of string`

                    - `user_location: optional BetaManagedAgentsUserLocation or null`

                      Approximate user location for search result localization.

                      - `type: "approximate"`

                        Location precision. Only "approximate" is supported.

                      - `city: optional string or null`

                        City name.

                        minLength: 1, maxLength: 255

                      - `country: optional string or null`

                        Two-letter ISO 3166-1 country code, uppercase.

                        pattern: `^[A-Z]{2}$`

                      - `region: optional string or null`

                        Region or state name.

                        minLength: 1, maxLength: 255

                      - `timezone: optional string or null`

                        IANA timezone identifier, e.g. "America/Los_Angeles".

                        minLength: 1, maxLength: 255

                - `default_config: BetaManagedAgentsAgentToolsetDefaultConfig`

                  Resolved default configuration for agent tools.

                  - `enabled: boolean`

                  - `permission_policy: BetaManagedAgentsAlwaysAllowPolicy or BetaManagedAgentsAlwaysAskPolicy or BetaManagedAgentsAutoPolicy`

                    Permission policy for tool execution.

                    - `BetaManagedAgentsAlwaysAllowPolicy object`

                      Tool calls are automatically approved without user confirmation.

                    - `BetaManagedAgentsAlwaysAskPolicy object`

                      Tool calls require user confirmation before execution.

                    - `BetaManagedAgentsAutoPolicy object`

                      The server evaluates each tool call individually, using the tool, its input, and the session content so far to judge whether the call is safe to execute or high-risk. Calls judged safe evaluate to allow, and calls judged high-risk evaluate to deny. When the server cannot reach a judgment, the call evaluates to ask or, for some causes, to deny (for example, when the organization is out of credits or has reached a spend limit).

              - `BetaManagedAgentsMCPToolset object`

                - `type: "mcp_toolset"`

                - `configs: array of BetaManagedAgentsMCPToolConfig`

                  - `enabled: boolean`

                  - `name: string`

                  - `permission_policy: BetaManagedAgentsAlwaysAllowPolicy or BetaManagedAgentsAlwaysAskPolicy or BetaManagedAgentsAutoPolicy`

                    Permission policy for tool execution.

                    - `BetaManagedAgentsAlwaysAllowPolicy object`

                      Tool calls are automatically approved without user confirmation.

                    - `BetaManagedAgentsAlwaysAskPolicy object`

                      Tool calls require user confirmation before execution.

                    - `BetaManagedAgentsAutoPolicy object`

                      The server evaluates each tool call individually, using the tool, its input, and the session content so far to judge whether the call is safe to execute or high-risk. Calls judged safe evaluate to allow, and calls judged high-risk evaluate to deny. When the server cannot reach a judgment, the call evaluates to ask or, for some causes, to deny (for example, when the organization is out of credits or has reached a spend limit).

                - `default_config: BetaManagedAgentsMCPToolsetDefaultConfig`

                  Resolved default configuration for all tools from an MCP server.

                  - `enabled: boolean`

                  - `permission_policy: BetaManagedAgentsAlwaysAllowPolicy or BetaManagedAgentsAlwaysAskPolicy or BetaManagedAgentsAutoPolicy`

                    Permission policy for tool execution.

                    - `BetaManagedAgentsAlwaysAllowPolicy object`

                      Tool calls are automatically approved without user confirmation.

                    - `BetaManagedAgentsAlwaysAskPolicy object`

                      Tool calls require user confirmation before execution.

                    - `BetaManagedAgentsAutoPolicy object`

                      The server evaluates each tool call individually, using the tool, its input, and the session content so far to judge whether the call is safe to execute or high-risk. Calls judged safe evaluate to allow, and calls judged high-risk evaluate to deny. When the server cannot reach a judgment, the call evaluates to ask or, for some causes, to deny (for example, when the organization is out of credits or has reached a spend limit).

                - `mcp_server_name: string`

              - `BetaManagedAgentsCustomTool object`

                A custom tool as returned in API responses.

                - `type: "custom"`

                - `description: string`

                - `input_schema: BetaManagedAgentsCustomToolInputSchema`

                  JSON Schema for custom tool input parameters.

                  - `type: "object"`

                  - `properties: optional map[unknown] or null`

                  - `required: optional array of string or null`

                - `name: string`

                - `permission_policy: optional BetaManagedAgentsAlwaysAllowPolicy or BetaManagedAgentsAlwaysAskPolicy or BetaManagedAgentsAutoPolicy`

                  Permission policy for this tool. May be absent when none was set, in which case the policy is `always_allow`.

                  - `BetaManagedAgentsAlwaysAllowPolicy object`

                    Tool calls are automatically approved without user confirmation.

                  - `BetaManagedAgentsAlwaysAskPolicy object`

                    Tool calls require user confirmation before execution.

                  - `BetaManagedAgentsAutoPolicy object`

                    The server evaluates each tool call individually, using the tool, its input, and the session content so far to judge whether the call is safe to execute or high-risk. Calls judged safe evaluate to allow, and calls judged high-risk evaluate to deny. When the server cannot reach a judgment, the call evaluates to ask or, for some causes, to deny (for example, when the organization is out of credits or has reached a spend limit).

              - `BetaManagedAgentsMemoryToolset20261030 object`

                The memory toolset of an agent, with every default filled in.

                - `type: "memory_toolset_20261030"`

                - `configs: array of BetaManagedAgentsMemoryToolConfig`

                  The memory tool configurations sent in the request, in the same order. Empty if none were sent.

                  - `type: BetaManagedAgentsMemoryToolName`

                    The same value as `name`.

                    - `"memory_list"`

                    - `"memory_read"`

                    - `"memory_search"`

                    - `"memory_write"`

                    - `"memory_str_replace"`

                    - `"memory_append"`

                    - `"memory_delete"`

                  - `enabled: boolean`

                  - `name: BetaManagedAgentsMemoryToolName`

                    Memory tool identifier. `memory_list`, `memory_read`, and `memory_search` are read operations. `memory_write`, `memory_str_replace`, `memory_append`, and `memory_delete` are write operations.

                  - `permission_policy: BetaManagedAgentsAlwaysAllowPolicy or BetaManagedAgentsAlwaysAskPolicy or BetaManagedAgentsAutoPolicy`

                    Permission policy for tool execution.

                    - `BetaManagedAgentsAlwaysAllowPolicy object`

                      Tool calls are automatically approved without user confirmation.

                    - `BetaManagedAgentsAlwaysAskPolicy object`

                      Tool calls require user confirmation before execution.

                    - `BetaManagedAgentsAutoPolicy object`

                      The server decides each tool call individually. From the tool, its input, and the session content so far, it judges whether the call is safe to execute or high-risk: safe calls evaluate to allow, and high-risk calls evaluate to deny. A call the server cannot judge evaluates to ask, or to deny for some causes, such as when the organization is out of credits or has reached a spend limit.

                - `default_config: BetaManagedAgentsAgentToolsetDefaultConfig`

                  Resolved default configuration for agent tools.

            - `version: number`

              Version of the agent the snapshot was taken from.

              format: int32

    - `name: string`

      Human-readable name of the agent.

    - `skills: array of BetaManagedAgentsSandboxSkill`

      Folders of skills available to the agent, with `{session_id}` filled in.

      - `BetaManagedAgentsSandboxPathSkill object`

        A folder in the session's sandbox that contains skills, as returned in API responses.

      - `BetaManagedAgentsS3MountSkill object`

        An S3 folder that contains skills, as returned in API responses.

    - `system: string or null`

      System prompt. Null if unset.

    - `tools: array of BetaManagedAgentsBedrockAgentTool`

      Tool configurations available to the agent.

      - `BetaManagedAgentsAgentToolset20260401 object`

      - `BetaManagedAgentsMCPToolset object`

      - `BetaManagedAgentsCustomTool object`

        A custom tool as returned in API responses.

      - `BetaManagedAgentsMemoryToolset20261030 object`

        The memory toolset of an agent, with every default filled in.

    - `version: number`

      Version of the agent the session was created from.

      format: int32

  - `archived_at: string or null`

    When the session was archived. Null if not archived.

    format: date-time

  - `budget: BetaManagedAgentsBudgetLimit or null`

    The session's enforced spend ceiling, or null when no budget is set. The field can also be absent: read that as no budget.

    - `type: "limit"`

    - `max_list_cost: BetaMonetaryAmount`

      Maximum list cost the session may accrue. List price is used regardless of any negotiated discount, so the cap takes effect at or before the point where the actual charge reaches this amount.

      - `amount: string`

        Amount in minor units of the currency, as an integer decimal string with no leading zeros: `"2500"` is $25.00 and `"50"` is fifty cents. It is a string rather than a number so that no floating-point rounding is ever applied.

        maxLength: 19, pattern: ^(0|[1-9]\d*)$

      - `currency: BetaCurrency`

        Uppercase ISO 4217 currency code. `USD` is the only currency supported at present; the accepted set is closed and grows only when a new currency is priced.

  - `created_at: string`

    When the session was created.

    format: date-time

  - `created_by: BetaManagedAgentsCallerIdentity or null`

    The caller that created the session. Null when no creator was recorded.

    - `BetaManagedAgentsPersonActor object`

      A person who signed in through an identity provider.

      - `type: "person_actor"`

      - `issuer: string`

        The person's identity provider.

        maxLength: 512

      - `subject: string`

        The person's subject at that identity provider.

        maxLength: 1024

    - `BetaManagedAgentsRoleActor object`

      An IAM role.

      - `type: "role_actor"`

      - `arn: string`

        The IAM role's ARN.

        maxLength: 768

      - `role_id: string`

        The IAM role's unique ID.

        maxLength: 128

    - `BetaManagedAgentsIAMUserActor object`

      An IAM user.

      - `type: "iam_user_actor"`

      - `arn: string`

        The IAM user's ARN at the time of the request. Renaming the user changes its ARN but not its ID.

        maxLength: 768

      - `iam_user_id: string`

        The IAM user's unique ID.

        maxLength: 128

    - `BetaManagedAgentsRootUserActor object`

      The root user of an AWS account.

      - `type: "root_user_actor"`

      - `arn: string`

        The root user's ARN.

        maxLength: 768

  - `environment_id: string`

    ARN of the sandbox where the session's built-in tools run.

  - `metadata: map[string]`

    Arbitrary key-value metadata.

  - `outcome_evaluations: array of BetaManagedAgentsOutcomeEvaluationResource`

    Per-outcome evaluation state. Amazon Bedrock does not support outcomes, so the list is empty unless the session already holds one.

    - `type: "outcome_evaluation"`

    - `completed_at: string or null`

      When the outcome reached a terminal result. Null while `pending`/`running`/`evaluating`.

      format: date-time

    - `description: string`

      What the agent should produce.

    - `explanation: string or null`

      The grader's verdict text from the most recent evaluation. For `satisfied`, it explains why the criteria are met; for `needs_revision` (intermediate), what is missing; for `failed`, why the failure is unrecoverable.

    - `iteration: number`

      0-indexed revision cycle the outcome is currently on.

      format: int32

    - `outcome_id: string`

      Server-generated `outc_` ID for this outcome.

    - `result: string`

      Current evaluation state: `pending` before the agent begins work, `running` while the agent produces or revises, and `evaluating` while the grader scores. `satisfied`, `max_iterations_reached`, `failed`, and `interrupted` are terminal.

  - `resource_arn: string or null`

    ARN of the session itself, not of an IAM role. It never changes. Null for a session that was created without one.

    maxLength: 512

  - `resources: array of BetaManagedAgentsBedrockSessionResource`

    Resources of the session's sandbox. They cannot be changed after the session is created.

    - `BetaManagedAgentsBedrockMemoryStoreResource object`

      A memory store attached to an agent session on Amazon Bedrock. `name` and `description` are copied from the memory store when the session is created.

      - `type: "memory_store"`

      - `id: string`

        Unique identifier of the resource.

        pattern: ^sesrsc_(local_)?01[1-9A-HJ-NP-Za-km-z]{22}$

      - `access: "read_write" or "read_only"`

        Access mode for the store. `read_write` if the request didn't set it.

        - `"read_write"`

        - `"read_only"`

      - `created_at: string`

        When the resource was created.

        format: date-time

      - `description: string`

        Description of the memory store when the session was created. Empty string when the store has none.

      - `instructions: string or null`

        Per-attachment guidance for the agent on how to use this store. Null if unset.

      - `memory_store_id: string`

        ID of the attached memory store (`memstore_...`).

      - `name: string`

        Display name of the memory store when the session was created.

      - `updated_at: string`

        When the resource was last updated.

        format: date-time

    - `BetaManagedAgentsS3MountResource object`

      An S3 folder mounted into the session's sandbox.

      - `type: "s3_mount"`

      - `id: string`

        Unique identifier of the resource.

        pattern: ^sesrsc_(local_)?01[1-9A-HJ-NP-Za-km-z]{22}$

      - `created_at: string`

        When the resource was created.

        format: date-time

      - `description: string or null`

        What the folder holds. Null if unset.

      - `instructions: string or null`

        How the agent should use the folder. Null if unset.

      - `is_output: boolean`

        Whether the agent writes finished work here.

      - `mount_as: "read_write" or "read_only"`

        The mode the folder is mounted in each time the sandbox starts, as set when the session was created. It does not report the folder's current mode.

        - `"read_write"`

        - `"read_only"`

      - `mount_path: string`

        Where the folder is mounted in the sandbox.

      - `region: string`

        AWS Region of the bucket.

      - `s3_uri: string`

        The S3 folder, with `{session_id}` filled in and exactly one trailing `/`.

      - `updated_at: string`

        When the resource was last updated.

        format: date-time

    - `BetaManagedAgentsS3ObjectResource object`

      One S3 object copied into the session's sandbox.

      - `type: "s3_object"`

      - `id: string`

        Unique identifier of the resource.

        pattern: ^sesrsc_(local_)?01[1-9A-HJ-NP-Za-km-z]{22}$

      - `created_at: string`

        When the resource was created.

        format: date-time

      - `description: string or null`

        What the file holds. Null if unset.

      - `instructions: string or null`

        How the agent should use the file. Null if unset.

      - `mount_path: string`

        Full path of the copied file in the sandbox.

      - `region: string`

        AWS Region of the bucket.

      - `s3_uri: string`

        The S3 object, with `{session_id}` filled in.

      - `updated_at: string`

        When the resource was last updated.

        format: date-time

    - `BetaManagedAgentsSandboxPathResource object`

      A folder or file that the session's sandbox already holds.

      - `type: "sandbox_path"`

      - `id: string`

        Unique identifier of the resource.

        pattern: ^sesrsc_(local_)?01[1-9A-HJ-NP-Za-km-z]{22}$

      - `created_at: string`

        When the resource was created.

        format: date-time

      - `description: string or null`

        What the path holds. Null if unset.

      - `instructions: string or null`

        How the agent should use the path. Null if unset.

      - `is_output: boolean`

        Whether the agent writes finished work here.

      - `path: string`

        Absolute path of the folder or file.

      - `updated_at: string`

        When the resource was last updated.

        format: date-time

  - `stats: BetaManagedAgentsSessionStats`

    Timing statistics for the session.

    - `active_seconds: optional number`

      Cumulative time in seconds the session spent in `running` status, summed over each thread's own active time. Excludes idle time.

      format: double

    - `duration_seconds: optional number`

      Elapsed time in seconds since session creation. For terminated sessions, the value is frozen at the final update.

      format: double

  - `status: "rescheduling" or "running" or "idle" or "terminated"`

    Current status of the session.

    - `"rescheduling"`

      A transient error occurred and the session is retrying automatically.

    - `"running"`

      Agent is actively executing.

    - `"idle"`

      Agent is waiting for input, including user messages or tool confirmations. Sessions start in `idle`.

    - `"terminated"`

      Session has ended, due to either an error or completion.

  - `title: string or null`

    Human-readable session title. Null until set.

  - `updated_at: string`

    When the session was last updated.

    format: date-time

  - `usage: BetaManagedAgentsSessionUsage`

    Cumulative usage for the session: tokens, active time, list cost, and server-executed tool requests.

    - `active_seconds: optional number`

      Cumulative time in seconds during which the session had at least one thread in `running` status. Overlapping activity from concurrent threads is counted once, unlike `stats.active_seconds`, which sums each thread's own active time. The session's runtime cost is priced on this duration.

      format: double

    - `cache_creation: optional BetaManagedAgentsCacheCreationUsage`

      Tokens used to create prompt cache entries, broken down by cache TTL.

      - `ephemeral_1h_input_tokens: optional number`

        Tokens used to create 1-hour ephemeral cache entries.

        format: int64

      - `ephemeral_5m_input_tokens: optional number`

        Tokens used to create 5-minute ephemeral cache entries.

        format: int64

    - `cache_read_input_tokens: optional number`

      Total tokens read from prompt cache.

      format: int64

    - `input_tokens: optional number`

      Total input tokens consumed across all turns.

      format: int64

    - `list_cost: optional BetaMonetaryAmount or null`

      Cumulative list cost of the session across all turns, priced at public list rates. Absent until cost tracking is available for the session.

    - `output_tokens: optional number`

      Total output tokens generated across all turns.

      format: int64

    - `server_tool_use: optional BetaManagedAgentsServerToolUsage or null`

      Cumulative server-executed tool usage across all turns. Absent until server-tool tracking is available for the session.

      - `web_fetch_requests: optional number`

        Number of server-executed web fetch requests.

        format: int32

      - `web_search_requests: optional number`

        Number of server-executed web search requests.

        format: int32

  - `working_directory: string`

    Absolute path in the sandbox where the session's built-in tools start.

  - `execution_identity: optional BetaManagedAgentsBedrockExecutionIdentity or null`

    The IAM role that the session runs as, given as an object: `{"type": "aws_role", "role_arn": "<role ARN>"}`. The role is set when the session is created and does not change. It is not the execution role of the sandbox that `environment_id` names. This field is null only for a session stored with no role, and no request can create such a session.

    - `BetaManagedAgentsAWSRoleExecutionIdentity object`

      An AWS IAM role principal as returned in API responses.

      - `type: "aws_role"`

      - `role_arn: string`

        The IAM role's ARN.
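
`BetaMonetaryAmount.amount` is a string of minor units, so displaying it takes a small conversion. The following is a minimal sketch, assuming the currency is `USD` with two decimal places; `format_usd` is a hypothetical helper name, not part of the API.

```bash
# Hypothetical helper: print an `amount` string (minor units) as dollars.
# Assumption: the currency is USD, so the last two digits are cents.
format_usd() {
  local amount="$1" dollars cents
  # Reject values outside the documented pattern ^(0|[1-9]\d*)$.
  case $amount in
    '' | *[!0-9]* | 0?*) return 1 ;;
  esac
  # Left-pad to three digits so there is always a dollar digit.
  while [ "${#amount}" -lt 3 ]; do amount="0$amount"; done
  dollars=${amount%??}        # everything except the last two digits
  cents=${amount#"$dollars"}  # the last two digits
  printf '$%s.%s\n' "$dollars" "$cents"
}

format_usd 2500  # prints $25.00
format_usd 50    # prints $0.50
```

The sketch uses only string operations because a 19-digit amount can exceed the signed 64-bit range of shell arithmetic.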
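
`stats.active_seconds` and `usage.active_seconds` differ when threads overlap. The sketch below illustrates the two counting rules on made-up intervals; the intervals and both function names are hypothetical, and this is not a description of how the server computes the values.

```bash
# Hypothetical data: one "start end" line per running period, in whole
# seconds since session creation. The first two periods overlap from 5 to 10.
intervals='0 10
5 15
20 25'

# Like stats.active_seconds: add up every period's own length.
summed_seconds() {
  local total=0 start end
  while read -r start end; do total=$((total + end - start)); done
  echo "$total"
}

# Like usage.active_seconds: count overlapping time once.
merged_seconds() {
  sort -n | {
    total=0
    covered=0  # end of the time already counted
    while read -r start end; do
      # Skip the part of this period that was already counted.
      if [ "$start" -lt "$covered" ]; then start=$covered; fi
      if [ "$end" -gt "$start" ]; then
        total=$((total + end - start))
        covered=$end
      fi
    done
    echo "$total"
  }
}

printf '%s\n' "$intervals" | summed_seconds  # prints 25
printf '%s\n' "$intervals" | merged_seconds  # prints 20
```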

## Example

```bash
curl "https://bedrock.$AWS_REGION.amazonaws.com/anthropic/v1/sessions/$SESSION_ID" \
    -H 'anthropic-version: 2026-10-21' \
    -H 'anthropic-beta: managed-agents-2026-04-01' \
    --aws-sigv4 "aws:amz:$AWS_REGION:bedrock" \
    --user "$AWS_ACCESS_KEY_ID:$AWS_SECRET_ACCESS_KEY" \
    -H "x-amz-security-token: $AWS_SESSION_TOKEN"
```
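
The `x-amz-security-token` header carries the session token that comes with temporary AWS credentials; long-term access keys have no such token. A minimal sketch of the same request that sends the header only when `AWS_SESSION_TOKEN` is set, assuming curl 7.75.0 or later for `--aws-sigv4` (`get_session` is a hypothetical wrapper name):

```bash
# Hypothetical wrapper: print the session JSON for the given session ID.
get_session() {
  local session_id="$1"
  # Reuse the positional parameters to hold the optional token header.
  set --
  if [ -n "${AWS_SESSION_TOKEN:-}" ]; then
    set -- -H "x-amz-security-token: $AWS_SESSION_TOKEN"
  fi
  # --fail makes curl exit nonzero on HTTP 4xx and 5xx responses.
  curl --fail --silent --show-error \
    "https://bedrock.$AWS_REGION.amazonaws.com/anthropic/v1/sessions/$session_id" \
    -H 'anthropic-version: 2026-10-21' \
    -H 'anthropic-beta: managed-agents-2026-04-01' \
    --aws-sigv4 "aws:amz:$AWS_REGION:bedrock" \
    --user "$AWS_ACCESS_KEY_ID:$AWS_SECRET_ACCESS_KEY" \
    "$@"
}
```

Call it as `get_session "$SESSION_ID"`.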

### Response (200)

```json
{
  "id": "sesn_011CZkZAtmR3yMPDzynEDxu7",
  "agent": {
    "id": "agent_011CZkYpogX7uDKUyvBTophP",
    "description": "A general-purpose starter agent.",
    "mcp_servers": [],
    "model": {
      "id": "us.anthropic.claude-sonnet-5-5",
      "effort": {
        "type": "low"
      },
      "inference_geo": "inference_geo",
      "speed": "standard"
    },
    "multiagent": null,
    "name": "My First Agent",
    "skills": [
      {
        "path": "/opt/company-skills",
        "type": "sandbox_path"
      }
    ],
    "system": "You are a general-purpose agent that can research, write code, run commands, and use connected tools to complete the user's task end to end.",
    "tools": [
      {
        "configs": [],
        "default_config": {
          "enabled": true,
          "permission_policy": {
            "type": "always_ask"
          }
        },
        "type": "agent_toolset_20260401"
      }
    ],
    "type": "agent",
    "version": 1
  },
  "archived_at": null,
  "budget": null,
  "created_at": "2026-03-15T10:00:00Z",
  "created_by": {
    "arn": "arn:aws:iam::111122223333:role/ExampleRole",
    "role_id": "AROAEXAMPLEID",
    "type": "role_actor"
  },
  "environment_id": "arn:aws:bedrock-agentcore:us-east-1:111122223333:runtime/example-sandbox-a1b2c3d4e5",
  "metadata": {
    "foo": "bar"
  },
  "outcome_evaluations": [],
  "resource_arn": null,
  "resources": [
    {
      "id": "sesrsc_011CZkZB2nPq8yVxKdE4wQ1b",
      "created_at": "2026-03-15T10:00:00Z",
      "description": "The finished claim report",
      "instructions": null,
      "is_output": true,
      "mount_as": "read_write",
      "mount_path": "/mnt/outputs",
      "region": "us-east-1",
      "s3_uri": "s3://acme-agents/outputs/sesn_011CZkZAtmR3yMPDzynEDxu7/",
      "type": "s3_mount",
      "updated_at": "2026-03-15T10:00:00Z"
    }
  ],
  "stats": {
    "active_seconds": 0,
    "duration_seconds": 0
  },
  "status": "idle",
  "title": "Claim 2291",
  "type": "session",
  "updated_at": "2026-03-15T10:00:00Z",
  "usage": {
    "active_seconds": 0,
    "cache_creation": {
      "ephemeral_1h_input_tokens": 0,
      "ephemeral_5m_input_tokens": 0
    },
    "cache_read_input_tokens": 0,
    "input_tokens": 0,
    "list_cost": {
      "amount": "2500",
      "currency": "USD"
    },
    "output_tokens": 0,
    "server_tool_use": {
      "web_fetch_requests": 0,
      "web_search_requests": 3
    }
  },
  "working_directory": "/mnt/workspace",
  "execution_identity": {
    "role_arn": "arn:aws:iam::111122223333:role/ExampleRole",
    "type": "aws_role"
  }
}
```
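
One way to use `status` is to poll until the agent stops working. This is a sketch, assuming `jq` is installed and temporary credentials are in the environment; the function names, the 5-second interval, and the 60-attempt default are hypothetical choices.

```bash
# Hypothetical helper: print the current status of $SESSION_ID (needs jq).
session_status() {
  curl --fail --silent --show-error \
    "https://bedrock.$AWS_REGION.amazonaws.com/anthropic/v1/sessions/$SESSION_ID" \
    -H 'anthropic-version: 2026-10-21' \
    -H 'anthropic-beta: managed-agents-2026-04-01' \
    --aws-sigv4 "aws:amz:$AWS_REGION:bedrock" \
    --user "$AWS_ACCESS_KEY_ID:$AWS_SECRET_ACCESS_KEY" \
    -H "x-amz-security-token: $AWS_SESSION_TOKEN" |
    jq -r '.status'
}

# Hypothetical helper: wait for idle or terminated and print which one.
# Returns 1 on an unexpected status and 2 when attempts run out.
wait_until_settled() {
  local attempts="${1:-60}" state  # assumed default: 60 attempts
  while [ "$attempts" -gt 0 ]; do
    state=$(session_status)
    case $state in
      idle | terminated) echo "$state"; return 0 ;;
      running | rescheduling) ;;  # still working or retrying: keep polling
      *) echo "unexpected status: $state" >&2; return 1 ;;
    esac
    attempts=$((attempts - 1))
    sleep 5  # assumed polling interval
  done
  return 2
}
```

Because sessions start in `idle`, a call made before the agent receives any input returns immediately.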
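
Comparing `usage.list_cost` with `budget.max_list_cost` requires handling a null or absent value on either side. A minimal sketch, assuming `jq` is installed, both amounts are in the same currency, and the response is saved to a file; the function names and printed labels are hypothetical.

```bash
# Hypothetical helper: succeed when amount $1 >= amount $2.
# With no leading zeros, the longer string is the larger number, and
# strings of equal length compare correctly in byte order.
amount_ge() {
  if [ "${#1}" -ne "${#2}" ]; then
    [ "${#1}" -gt "${#2}" ]
    return
  fi
  [ "$(printf '%s\n%s\n' "$1" "$2" | LC_ALL=C sort | tail -n 1)" = "$1" ]
}

# Hypothetical helper: $1 is the limit, $2 is the spend; empty means missing.
budget_state() {
  if [ -z "$1" ]; then
    echo 'no budget'
  elif [ -z "$2" ]; then
    echo 'cost unavailable'
  elif amount_ge "$2" "$1"; then
    echo 'limit reached'
  else
    echo 'within budget'
  fi
}

# Hypothetical helper: read both amounts from a saved response (needs jq).
# `// empty` turns a null or absent value into an empty string.
budget_state_of() {
  budget_state \
    "$(jq -r '.budget.max_list_cost.amount // empty' "$1")" \
    "$(jq -r '.usage.list_cost.amount // empty' "$1")"
}
```

For the response above, where `budget` is null, `budget_state_of` prints `no budget`.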
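
Only `s3_mount` and `sandbox_path` resources have `is_output`, and they name their location differently (`mount_path` and `path`). The following sketch lists where the agent writes finished work, assuming `jq` is installed; `output_paths` is a hypothetical name.

```bash
# Hypothetical helper: read session JSON on stdin and print each output
# location in the sandbox, one per line (needs jq).
output_paths() {
  # Resources without is_output yield null and are filtered out.
  # s3_mount uses mount_path; sandbox_path falls back to path.
  jq -r '.resources[] | select(.is_output == true) | (.mount_path // .path)'
}
```

For the response above, the only line printed is `/mnt/outputs`.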