---
title: Get Session
url: https://platform.claude.com/docs/en/api/beta/sessions/retrieve
---

# Get Session

See the [Amazon Bedrock version](/docs/en/api/http/beta/bedrock/sessions/retrieve.md) of this page.

**GET** `/v1/sessions/{session_id}`

Retrieve a Managed Agents `session` by its ID.

## Path parameters

- `session_id: string`
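
A minimal sketch of substituting `session_id` into the path. The host `https://api.anthropic.com` is the one used in this page's example request, and `session_url` is a hypothetical helper name.

```python
from urllib.parse import quote

BASE_URL = "https://api.anthropic.com"


def session_url(session_id: str) -> str:
    """Hypothetical helper: URL for GET /v1/sessions/{session_id}."""
    if not session_id:
        raise ValueError("session_id must not be empty")
    # safe="" also percent-encodes "/", so the ID stays one path segment.
    encoded_id = quote(session_id, safe="")
    return f"{BASE_URL}/v1/sessions/{encoded_id}"
```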

## Headers

- `"anthropic-version": optional string`

  The version of the Claude API you want to use.

  Read more about [versioning and our version history](https://platform.claude.com/docs/en/api/versioning?sdk=http).

- `"anthropic-beta": optional array of AnthropicBeta`

  This endpoint is in beta: although the header is typed as optional, requests must include `managed-agents-2026-04-01` in it.

  - `string`

  - `"computer-use-2024-10-22"`

  - `"computer-use-2025-01-24"`

  - `"output-128k-2025-02-19"`

  - `"mcp-client-2025-04-04"`

  - `"mcp-client-2025-11-20"`

  - `"dev-full-thinking-2025-05-14"`

  - `"interleaved-thinking-2025-05-14"`

  - `"code-execution-2025-05-22"`

  - `"context-1m-2025-08-07"`

  - `"context-management-2025-06-27"`

  - `"model-context-window-exceeded-2025-08-26"`

  - `"fast-mode-2026-02-01"`

  - `"output-300k-2026-03-24"`

  - `"user-profiles-2026-03-24"`

  - `"user-profiles-2026-08-18"`

  - `"user-profiles-2026-09-04"`

  - `"advisor-tool-2026-03-01"`

  - `"managed-agents-2026-04-01"`

  - `"dreaming-2026-04-21"`

  - `"thinking-token-count-2026-05-13"`

  - `"server-side-fallback-2026-06-01"`

  - `"server-side-fallback-2026-07-01"`

  - `"fallback-credit-2026-06-01"`

  - `"fallback-credit-2026-07-01"`

  - `"agent-memory-2026-07-22"`

  - `"mid-conversation-tool-changes-2026-07-01"`

  - `"compact-2026-01-12"`

  - `"computer-use-2025-11-24"`

  - `"mcp-tunnels-2026-06-22"`

  - `"structured-outputs-2025-11-13"`

  - `"task-budgets-2026-03-13"`

  - `"thinking-display-updates-2026-08-18"`

  - `"mid-conversation-output-config-2026-07-01"`

  - `"thinking-binding-controls-2026-08-01"`

  - `"mid-conversation-system-clear-at-2026-08-21"`

  - `"compact-2026-09-04"`

  - `"inline-tools-2026-09-15"`

  - `"mcp-client-2026-09-15"`

  - `"ce-plugins-2026-09-01"`

  - `"spend-limit-reads-2026-09-26"`

  - `"telemetry-destinations-2026-08-11"`

  - `"webhooks-2026-10-07"`

  - `"admin-user-sign-out-2026-10-08"`

  - `"message-threads-2026-08-12"`

  - `"analytics-usage-cost-2026-08-24"`

  - `"experimental-claude-tag-2026-10-21"`

  - `"admin-ip-allowlist-2026-10-22"`

  - `"ce-claude-code-managed-settings-2026-10-06"`

  - `"ce-connectors-2026-09-16"`

  - `"ce-project-tags-2026-10-09"`

  - `"efs-2026-10-01"`

  - `"google-managed-data-controls-2026-09-01"`

  - `"mcp-client-2026-11-21"`

  - `"platform-efs-attestation-2026-11-05"`

  - `"resumption-2026-10-08"`

  - `"thinking-display-titles-2026-12-01"`

  - `"user-profiles-billing-2026-10-01"`

- `"anthropic-workspace-id": optional string`

  Optional header to select the Workspace for this request. The value is a Workspace ID (for example, `wrkspc_011CZkZaBF1tNoB5wlCeusgy`).

  Only needed for credentials that can act on more than one Workspace. A credential that belongs to a specific Workspace may omit it; if sent, it must match that Workspace.
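
The headers above could be assembled as in the following sketch, which always sends the required beta value and adds the Workspace header only when one is given. The `Authorization` header and the `2026-10-21` version value match this page's example request, and multiple beta values are separated by commas; `build_request` and `fetch_session` are hypothetical helper names.

```python
import json
import urllib.request
from typing import Iterable, Optional

REQUIRED_BETA = "managed-agents-2026-04-01"


def build_request(
    url: str,
    api_key: str,
    extra_betas: Iterable[str] = (),
    workspace_id: Optional[str] = None,
) -> urllib.request.Request:
    """Hypothetical helper: prepare (but do not send) the GET request."""
    # dict.fromkeys drops duplicate beta names while keeping their order.
    betas = dict.fromkeys([REQUIRED_BETA, *extra_betas])
    headers = {
        "Authorization": f"Bearer {api_key}",
        "anthropic-version": "2026-10-21",
        "anthropic-beta": ",".join(betas),  # Comma-separated list.
    }
    # Only needed for credentials that can act on more than one Workspace.
    if workspace_id is not None:
        headers["anthropic-workspace-id"] = workspace_id
    return urllib.request.Request(url, headers=headers, method="GET")


def fetch_session(request: urllib.request.Request) -> dict:
    """Hypothetical helper: send the request and decode the JSON body."""
    with urllib.request.urlopen(request, timeout=30) as response:
        return json.load(response)
```

Building the request separately from sending it makes the header logic easy to check without network access. Pass the full session URL as `url`, then hand the result to `fetch_session`.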

## Returns
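
Many fields in the response schema are unions distinguished by a `type` value. As a rough sketch, assuming the response has been decoded into a plain `dict`, a client might branch on `type` to read `agent.execution_identity` and `agent.multiagent`. The helper names and the fallback for unrecognized types are illustrative assumptions.

```python
from typing import List, Optional


def describe_identity(identity: dict) -> str:
    """Hypothetical helper: summarize agent.execution_identity."""
    if identity["type"] == "aws_role":
        return "AWS role " + identity["role_arn"]
    if identity["type"] == "service_account":
        return "Anthropic-managed service account"
    # Assumption: tolerate variants not listed in the schema.
    return "unknown identity type " + identity["type"]


def listed_thread_agents(multiagent: Optional[dict]) -> List[dict]:
    """Hypothetical helper: agent definitions listed as spawnable threads."""
    if multiagent is None:
        return []  # Single-threaded agent.
    if multiagent["type"] == "coordinator":
        # The roster can mix agents and advisors; keep only the agents.
        return [a for a in multiagent["agents"] if a["type"] == "agent"]
    if multiagent["type"] == "multiagent_20261001":
        subagents = multiagent["subagents"]
        if subagents["type"] == "enabled":
            return subagents["predefined_agents"]
        return []  # Subagents are disabled.
    return []  # Assumption: treat unrecognized topologies as listing none.
```

Inline agents are not saved, so `listed_thread_agents` does not cover them even when `inline_agents` is enabled.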

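Some tool settings in the schema treat a null or absent value as the permissive default, notably `url_sources` on the `web_fetch` tool and `permission_policy` on custom tools. The sketch below is one client-side reading of those rules, not the server's enforcement logic; it ignores `allowed_domains` and `blocked_domains`, and the helper names are hypothetical.

```python
from typing import Optional


def tool_results_allowed(
    url_sources: Optional[dict], source: str, tool_name: str
) -> bool:
    """Hypothetical helper: may URLs from this tool's results be fetched?

    source is "client_tool_results" or "server_tool_results".
    """
    if url_sources is None:
        return True  # Not set: every source is allowed.
    rule = url_sources[source]
    if rule is None or rule["type"] == "all":
        return True
    if rule["type"] == "none":
        return False
    # Names are compared exactly, so matching is case-sensitive.
    names = {ref["name"] for ref in rule["tools"]}
    if rule["type"] == "only":
        return tool_name in names
    if rule["type"] == "except":
        return tool_name not in names
    raise ValueError("unrecognized filter type: " + rule["type"])


def custom_tool_policy(tool: dict) -> str:
    """Hypothetical helper: an absent policy means always_allow."""
    policy = tool.get("permission_policy")
    return policy["type"] if policy else "always_allow"
```
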
- `BetaManagedAgentsSession object`

  A Managed Agents `session`.

  - `type: "session"`

  - `id: string`

  - `agent: BetaManagedAgentsSessionAgent`

    Resolved `agent` definition for a `session`. Snapshot of the `agent` at `session` creation time.

    - `type: "agent"`

    - `id: string`

    - `description: string or null`

    - `execution_identity: BetaManagedAgentsExecutionIdentity`

      Execution principal snapshotted from the agent at session creation. Always present; `{"type": "service_account"}` when runs carry no customer-named principal.

      - `BetaManagedAgentsAWSRoleExecutionIdentity object`

        An AWS IAM role principal as returned in API responses.

        - `type: "aws_role"`

        - `role_arn: string`

          The IAM role's ARN.

      - `BetaManagedAgentsServiceAccountExecutionIdentity object`

        The Anthropic-managed service account as returned in API responses.

        - `type: "service_account"`

    - `mcp_servers: array of BetaManagedAgentsMCPServerURLDefinition`

      - `type: "url"`

      - `name: string`

      - `url: string`

    - `model: BetaManagedAgentsModelConfig`

      Model identifier and configuration.

      - `id: BetaManagedAgentsModel`

        The model that powers the agent.

        See [models](https://docs.anthropic.com/en/docs/models-overview) for additional details and options.

        - `"claude-opus-5-6"`

          Powerful intelligence for coding, knowledge work, and long-running agents

        - `"claude-sonnet-5-6"`

          Efficient model for coding and agents

        - `"claude-fable-5-2"`

          Built for the most ambitious work in coding, enterprise workflows, and the sciences

        - `"claude-haiku-5-5"`

          Fastest model for high-volume, real-time tasks

        - `"claude-sonnet-5-5"`

          Efficient model for coding and agents

        - `"claude-opus-5-5"`

          Powerful intelligence for coding, knowledge work, and long-running agents

        - `"claude-fable-5-1"`

          Frontier intelligence for ambitious tasks across coding, scientific discovery, and enterprise workflows

        - `"claude-sonnet-5"`

          Efficient model for coding and agents

        - `"claude-fable-5"`

          Next generation of intelligence for the hardest knowledge work and coding problems

        - `"claude-opus-5"`

          Powerful intelligence for long-running agents and coding

        - `"claude-opus-4-8"`

          Powerful intelligence for long-running agents and coding

        - `"claude-opus-4-7"`

          Powerful intelligence for long-running agents and coding

        - `"claude-opus-4-6"`

          Powerful intelligence for long-running agents and coding

        - `"claude-sonnet-4-6"`

          Best combination of speed and intelligence

        - `"claude-haiku-4-5"`

        - `"claude-haiku-4-5-20251001"`

        - `"claude-opus-4-5"`

          **Deprecated**: Will reach end-of-life on January 22, 2027. Please migrate to `claude-opus-5-5`. See [model deprecations](https://docs.anthropic.com/en/docs/resources/model-deprecations) for more information.

          Powerful intelligence for long-running agents and coding

        - `"claude-opus-4-5-20251101"`

          **Deprecated**: Will reach end-of-life on January 22, 2027. Please migrate to `claude-opus-5-5`. See [model deprecations](https://docs.anthropic.com/en/docs/resources/model-deprecations) for more information.

          Powerful intelligence for long-running agents and coding

        - `string`

      - `effort: optional BetaManagedAgentsEffortLow or BetaManagedAgentsEffortMedium or BetaManagedAgentsEffortHigh or 2 more`

        How hard Claude works on each inference call. The object's `type` is one of `low`, `medium`, `high`, `xhigh`, or `max`. Always present; when no value is supplied, it resolves to the per-model default at save time.

        - `BetaManagedAgentsEffortLow object`

          Low effort. Favors latency over reasoning depth.

          - `type: "low"`

        - `BetaManagedAgentsEffortMedium object`

          Medium effort. Balances latency and reasoning depth.

          - `type: "medium"`

        - `BetaManagedAgentsEffortHigh object`

          High effort. Favors reasoning depth.

          - `type: "high"`

        - `BetaManagedAgentsEffortXHigh object`

          Extra-high effort. Not all models accept this level.

          - `type: "xhigh"`

        - `BetaManagedAgentsEffortMax object`

          Maximum effort. Favors reasoning depth over latency.

          - `type: "max"`

      - `inference_geo: optional string`

        Geographic region for model inference. When unset, requests fall back to the workspace's `default_inference_geo`.

      - `speed: optional "standard" or "fast"`

        Inference speed mode. `fast` provides significantly faster output token generation at premium pricing. Defaults to `standard`. Not all models support `fast`; invalid combinations are rejected at creation time.

        - `"standard"`

        - `"fast"`

    - `multiagent: BetaManagedAgentsSessionMultiagent or null`

      Resolved multiagent orchestration configuration. Null when the agent is single-threaded.

      - `BetaManagedAgentsSessionMultiagentCoordinator object`

        Resolved coordinator topology with full agent definitions for each roster member.

        - `type: "coordinator"`

        - `agents: array of BetaManagedAgentsSessionThreadAgent or BetaManagedAgentsAdvisor`

          Full `agent` definitions the coordinator may spawn as session threads. The array can also contain advisor entries.

          - `BetaManagedAgentsSessionThreadAgent object`

            Resolved `agent` definition for a single `session_thread`. Snapshot of the agent at thread creation time. The multiagent roster is not repeated here; read it from `Session.agent`.

            - `type: "agent"`

            - `id: string`

            - `description: string or null`

            - `execution_identity: BetaManagedAgentsExecutionIdentity`

              Execution principal snapshotted from the agent at session creation. Always present; `{"type": "service_account"}` when runs carry no customer-named principal.

            - `mcp_servers: array of BetaManagedAgentsMCPServerURLDefinition`

              - `type: "url"`

              - `name: string`

              - `url: string`

            - `model: BetaManagedAgentsModelConfig`

              Model identifier and configuration.

            - `name: string`

            - `skills: array of BetaManagedAgentsAnthropicSkill or BetaManagedAgentsCustomSkill`

              - `BetaManagedAgentsAnthropicSkill object`

                A resolved Anthropic-managed skill.

                - `type: "anthropic"`

                - `skill_id: string`

                - `version: string`

              - `BetaManagedAgentsCustomSkill object`

                A resolved user-created custom skill.

                - `type: "custom"`

                - `skill_id: string`

                - `version: string`

            - `system: string or null`

            - `tools: array of BetaManagedAgentsAgentToolset20260401 or BetaManagedAgentsMCPToolset or BetaManagedAgentsCustomTool`

              - `BetaManagedAgentsAgentToolset20260401 object`

                - `type: "agent_toolset_20260401"`

                - `configs: array of BetaManagedAgentsAgentToolConfig`

                  - `BetaManagedAgentsBashToolConfig object`

                    Configuration for the bash tool.

                    - `type: "bash"`

                    - `enabled: boolean`

                    - `name: "bash"`

                    - `permission_policy: BetaManagedAgentsAlwaysAllowPolicy or BetaManagedAgentsAlwaysAskPolicy or BetaManagedAgentsAutoPolicy`

                      Permission policy for tool execution.

                      - `BetaManagedAgentsAlwaysAllowPolicy object`

                        Tool calls are automatically approved without user confirmation.

                        - `type: "always_allow"`

                      - `BetaManagedAgentsAlwaysAskPolicy object`

                        Tool calls require user confirmation before execution.

                        - `type: "always_ask"`

                      - `BetaManagedAgentsAutoPolicy object`

                        The server decides each tool call individually. Based on the tool, its input, and the session content so far, it allows calls it judges safe and denies calls it judges high-risk. If the server cannot reach a judgment, the call evaluates to ask or, for some causes (for example, when the organization is out of credits or has reached a spend limit), to deny.

                        - `type: "auto"`

                  - `BetaManagedAgentsEditToolConfig object`

                    Configuration for the edit tool.

                    - `type: "edit"`

                    - `enabled: boolean`

                    - `name: "edit"`

                    - `permission_policy: BetaManagedAgentsAlwaysAllowPolicy or BetaManagedAgentsAlwaysAskPolicy or BetaManagedAgentsAutoPolicy`

                      Permission policy for tool execution.

                      - `BetaManagedAgentsAlwaysAllowPolicy object`

                        Tool calls are automatically approved without user confirmation.

                      - `BetaManagedAgentsAlwaysAskPolicy object`

                        Tool calls require user confirmation before execution.

                      - `BetaManagedAgentsAutoPolicy object`

                        The server decides each tool call individually. Based on the tool, its input, and the session content so far, it allows calls it judges safe and denies calls it judges high-risk. If the server cannot reach a judgment, the call evaluates to ask or, for some causes (for example, when the organization is out of credits or has reached a spend limit), to deny.

                  - `BetaManagedAgentsReadToolConfig object`

                    Configuration for the read tool.

                    - `type: "read"`

                    - `enabled: boolean`

                    - `name: "read"`

                    - `permission_policy: BetaManagedAgentsAlwaysAllowPolicy or BetaManagedAgentsAlwaysAskPolicy or BetaManagedAgentsAutoPolicy`

                      Permission policy for tool execution.

                      - `BetaManagedAgentsAlwaysAllowPolicy object`

                        Tool calls are automatically approved without user confirmation.

                      - `BetaManagedAgentsAlwaysAskPolicy object`

                        Tool calls require user confirmation before execution.

                      - `BetaManagedAgentsAutoPolicy object`

                        The server decides each tool call individually. Based on the tool, its input, and the session content so far, it allows calls it judges safe and denies calls it judges high-risk. If the server cannot reach a judgment, the call evaluates to ask or, for some causes (for example, when the organization is out of credits or has reached a spend limit), to deny.

                  - `BetaManagedAgentsWriteToolConfig object`

                    Configuration for the write tool.

                    - `type: "write"`

                    - `enabled: boolean`

                    - `name: "write"`

                    - `permission_policy: BetaManagedAgentsAlwaysAllowPolicy or BetaManagedAgentsAlwaysAskPolicy or BetaManagedAgentsAutoPolicy`

                      Permission policy for tool execution.

                      - `BetaManagedAgentsAlwaysAllowPolicy object`

                        Tool calls are automatically approved without user confirmation.

                      - `BetaManagedAgentsAlwaysAskPolicy object`

                        Tool calls require user confirmation before execution.

                      - `BetaManagedAgentsAutoPolicy object`

                        The server decides each tool call individually. Based on the tool, its input, and the session content so far, it allows calls it judges safe and denies calls it judges high-risk. If the server cannot reach a judgment, the call evaluates to ask or, for some causes (for example, when the organization is out of credits or has reached a spend limit), to deny.

                  - `BetaManagedAgentsGlobToolConfig object`

                    Configuration for the glob tool.

                    - `type: "glob"`

                    - `enabled: boolean`

                    - `name: "glob"`

                    - `permission_policy: BetaManagedAgentsAlwaysAllowPolicy or BetaManagedAgentsAlwaysAskPolicy or BetaManagedAgentsAutoPolicy`

                      Permission policy for tool execution.

                      - `BetaManagedAgentsAlwaysAllowPolicy object`

                        Tool calls are automatically approved without user confirmation.

                      - `BetaManagedAgentsAlwaysAskPolicy object`

                        Tool calls require user confirmation before execution.

                      - `BetaManagedAgentsAutoPolicy object`

                        The server decides each tool call individually. Based on the tool, its input, and the session content so far, it allows calls it judges safe and denies calls it judges high-risk. If the server cannot reach a judgment, the call evaluates to ask or, for some causes (for example, when the organization is out of credits or has reached a spend limit), to deny.

                  - `BetaManagedAgentsGrepToolConfig object`

                    Configuration for the grep tool.

                    - `type: "grep"`

                    - `enabled: boolean`

                    - `name: "grep"`

                    - `permission_policy: BetaManagedAgentsAlwaysAllowPolicy or BetaManagedAgentsAlwaysAskPolicy or BetaManagedAgentsAutoPolicy`

                      Permission policy for tool execution.

                      - `BetaManagedAgentsAlwaysAllowPolicy object`

                        Tool calls are automatically approved without user confirmation.

                      - `BetaManagedAgentsAlwaysAskPolicy object`

                        Tool calls require user confirmation before execution.

                      - `BetaManagedAgentsAutoPolicy object`

                        The server decides each tool call individually. Based on the tool, its input, and the session content so far, it allows calls it judges safe and denies calls it judges high-risk. If the server cannot reach a judgment, the call evaluates to ask or, for some causes (for example, when the organization is out of credits or has reached a spend limit), to deny.

                  - `BetaManagedAgentsWebFetchToolConfig object`

                    Configuration for the `web_fetch` tool.

                    - `type: "web_fetch"`

                    - `enabled: boolean`

                    - `name: "web_fetch"`

                    - `permission_policy: BetaManagedAgentsAlwaysAllowPolicy or BetaManagedAgentsAlwaysAskPolicy or BetaManagedAgentsAutoPolicy`

                      Permission policy for tool execution.

                      - `BetaManagedAgentsAlwaysAllowPolicy object`

                        Tool calls are automatically approved without user confirmation.

                      - `BetaManagedAgentsAlwaysAskPolicy object`

                        Tool calls require user confirmation before execution.

                      - `BetaManagedAgentsAutoPolicy object`

                        The server decides each tool call individually. Based on the tool, its input, and the session content so far, it allows calls it judges safe and denies calls it judges high-risk. If the server cannot reach a judgment, the call evaluates to ask or, for some causes (for example, when the organization is out of credits or has reached a spend limit), to deny.

                    - `url_sources: BetaManagedAgentsWebFetchURLSources or null`

                      Which sources contribute URLs the tool may fetch, always in the object form. Null when not set, which allows every source.

                      - `client_tool_results: BetaManagedAgentsWebFetchURLSourceToolFilter or null`

                        Which custom tools' results contribute URLs that may be fetched. Null when not set, which allows every custom tool's results.

                        - `BetaManagedAgentsWebFetchURLSourceAll object`

                          Every URL from this source may be fetched. This is the default.

                          - `type: "all"`

                        - `BetaManagedAgentsWebFetchURLSourceNone object`

                          This source contributes no URLs that may be fetched.

                          - `type: "none"`

                        - `BetaManagedAgentsWebFetchURLSourceOnly object`

                          Only the named tools' results contribute URLs that may be fetched.

                          - `type: "only"`

                          - `tools: array of BetaManagedAgentsWebFetchURLSourceToolReference`

                            The tools whose results contribute. Between 1 and 128 entries, each with a unique name. An empty list is rejected; use `"none"` to exclude every tool's results.

                            - `type: "tool_reference"`

                              Must be "tool_reference".

                            - `name: string`

                              Name of the tool. Matched exactly and case-sensitively.

                              minLength: 1, maxLength: 128

                        - `BetaManagedAgentsWebFetchURLSourceExcept object`

                          Every tool's results contribute URLs that may be fetched, except the named tools' results.

                          - `type: "except"`

                          - `tools: array of BetaManagedAgentsWebFetchURLSourceToolReference`

                            The tools whose results do not contribute. Between 1 and 128 entries, each with a unique name. An empty list is rejected; use `"all"` to include every tool's results.

                            - `type: "tool_reference"`

                              Must be "tool_reference".

                            - `name: string`

                              Name of the tool. Matched exactly and case-sensitively.

                              minLength: 1, maxLength: 128

                      - `server_tool_results: BetaManagedAgentsWebFetchURLSourceToolFilter or null`

                        Which of the `web_search` and `web_fetch` tools' results contribute URLs that may be fetched. Null when not set, which allows both.

                      - `user_input: BetaManagedAgentsWebFetchURLSourceUserInput or null`

                        Whether URLs in the text of user messages may be fetched. Null when not set, which allows them.

                        - `BetaManagedAgentsWebFetchURLSourceAll object`

                          Every URL from this source may be fetched. This is the default.

                        - `BetaManagedAgentsWebFetchURLSourceNone object`

                          This source contributes no URLs that may be fetched.

                    - `allowed_domains: optional array of string`

                    - `blocked_domains: optional array of string`

                    - `max_content_tokens: optional number or null`

                      format: int32

                  - `BetaManagedAgentsWebSearchToolConfig object`

                    Configuration for the `web_search` tool.

                    - `type: "web_search"`

                    - `enabled: boolean`

                    - `name: "web_search"`

                    - `permission_policy: BetaManagedAgentsAlwaysAllowPolicy or BetaManagedAgentsAlwaysAskPolicy or BetaManagedAgentsAutoPolicy`

                      Permission policy for tool execution.

                      - `BetaManagedAgentsAlwaysAllowPolicy object`

                        Tool calls are automatically approved without user confirmation.

                      - `BetaManagedAgentsAlwaysAskPolicy object`

                        Tool calls require user confirmation before execution.

                      - `BetaManagedAgentsAutoPolicy object`

                        The server decides each tool call individually. Based on the tool, its input, and the session content so far, it allows calls it judges safe and denies calls it judges high-risk. If the server cannot reach a judgment, the call evaluates to ask or, for some causes (for example, when the organization is out of credits or has reached a spend limit), to deny.

                    - `allowed_domains: optional array of string`

                    - `blocked_domains: optional array of string`

                    - `user_location: optional BetaManagedAgentsUserLocation or null`

                      Approximate user location for search result localization.

                      - `type: "approximate"`

                        Location precision. Only "approximate" is supported.

                      - `city: optional string or null`

                        City name.

                        minLength: 1, maxLength: 255

                      - `country: optional string or null`

                        Two-letter ISO 3166-1 country code, uppercase.

                        pattern: `^[A-Z]{2}$`

                      - `region: optional string or null`

                        Region or state name.

                        minLength: 1, maxLength: 255

                      - `timezone: optional string or null`

                        IANA timezone identifier, e.g. "America/Los_Angeles".

                        minLength: 1, maxLength: 255

                - `default_config: BetaManagedAgentsAgentToolsetDefaultConfig`

                  Resolved default configuration for agent tools.

                  - `enabled: boolean`

                  - `permission_policy: BetaManagedAgentsAlwaysAllowPolicy or BetaManagedAgentsAlwaysAskPolicy or BetaManagedAgentsAutoPolicy`

                    Permission policy for tool execution.

                    - `BetaManagedAgentsAlwaysAllowPolicy object`

                      Tool calls are automatically approved without user confirmation.

                    - `BetaManagedAgentsAlwaysAskPolicy object`

                      Tool calls require user confirmation before execution.

                    - `BetaManagedAgentsAutoPolicy object`

                      The server decides each tool call individually. Based on the tool, its input, and the session content so far, it allows calls it judges safe and denies calls it judges high-risk. If the server cannot reach a judgment, the call evaluates to ask or, for some causes (for example, when the organization is out of credits or has reached a spend limit), to deny.

              - `BetaManagedAgentsMCPToolset object`

                - `type: "mcp_toolset"`

                - `configs: array of BetaManagedAgentsMCPToolConfig`

                  - `enabled: boolean`

                  - `name: string`

                  - `permission_policy: BetaManagedAgentsAlwaysAllowPolicy or BetaManagedAgentsAlwaysAskPolicy or BetaManagedAgentsAutoPolicy`

                    Permission policy for tool execution.

                    - `BetaManagedAgentsAlwaysAllowPolicy object`

                      Tool calls are automatically approved without user confirmation.

                    - `BetaManagedAgentsAlwaysAskPolicy object`

                      Tool calls require user confirmation before execution.

                    - `BetaManagedAgentsAutoPolicy object`

                      The server decides each tool call individually. Based on the tool, its input, and the session content so far, it allows calls it judges safe and denies calls it judges high-risk. If the server cannot reach a judgment, the call evaluates to ask or, for some causes (for example, when the organization is out of credits or has reached a spend limit), to deny.

                - `default_config: BetaManagedAgentsMCPToolsetDefaultConfig`

                  Resolved default configuration for all tools from an MCP server.

                  - `enabled: boolean`

                  - `permission_policy: BetaManagedAgentsAlwaysAllowPolicy or BetaManagedAgentsAlwaysAskPolicy or BetaManagedAgentsAutoPolicy`

                    Permission policy for tool execution.

                    - `BetaManagedAgentsAlwaysAllowPolicy object`

                      Tool calls are automatically approved without user confirmation.

                    - `BetaManagedAgentsAlwaysAskPolicy object`

                      Tool calls require user confirmation before execution.

                    - `BetaManagedAgentsAutoPolicy object`

                      The server decides each tool call individually. Based on the tool, its input, and the session content so far, it allows calls it judges safe and denies calls it judges high-risk. If the server cannot reach a judgment, the call evaluates to ask or, for some causes (for example, when the organization is out of credits or has reached a spend limit), to deny.

                - `mcp_server_name: string`

              - `BetaManagedAgentsCustomTool object`

                A custom tool as returned in API responses.

                - `type: "custom"`

                - `description: string`

                - `input_schema: BetaManagedAgentsCustomToolInputSchema`

                  JSON Schema for custom tool input parameters.

                  - `type: "object"`

                  - `properties: optional map[unknown] or null`

                  - `required: optional array of string or null`

                - `name: string`

                - `permission_policy: optional BetaManagedAgentsAlwaysAllowPolicy or BetaManagedAgentsAlwaysAskPolicy or BetaManagedAgentsAutoPolicy`

                  Permission policy for this tool. May be absent when none was set, which means `always_allow`.

                  - `BetaManagedAgentsAlwaysAllowPolicy object`

                    Tool calls are automatically approved without user confirmation.

                  - `BetaManagedAgentsAlwaysAskPolicy object`

                    Tool calls require user confirmation before execution.

                  - `BetaManagedAgentsAutoPolicy object`

                    The server decides each tool call individually. Based on the tool, its input, and the session content so far, it allows calls it judges safe and denies calls it judges high-risk. If the server cannot reach a judgment, the call evaluates to ask or, for some causes (for example, when the organization is out of credits or has reached a spend limit), to deny.

            - `version: number`

              format: int32

          - `BetaManagedAgentsAdvisor object`

            Platform advisor roster entry: a model the session's primary thread may consult mid-turn.

            - `type: "advisor"`

            - `model: string`

              The advisor model ID.

      - `BetaManagedAgentsSessionMultiagent20261001 object`

        Resolved multiagent configuration with three members (`advisor`, `subagents`, and `workflows`), as copied to the `session` at creation.

        - `type: "multiagent_20261001"`

        - `advisor: BetaManagedAgentsMultiagentAdvisor`

          Whether the session's primary thread can consult an advisor model.

          - `BetaManagedAgentsMultiagentAdvisorEnabled object`

            The session's primary thread can consult `model` mid-turn.

            - `type: "enabled"`

            - `model: string`

              The advisor model ID.

          - `BetaManagedAgentsMultiagentAdvisorDisabled object`

            The agent has no advisor.

            - `type: "disabled"`

        - `subagents: BetaManagedAgentsSessionMultiagentSubagents`

          Whether the agent can spawn session threads.

          - `BetaManagedAgentsSessionMultiagentSubagentsEnabled object`

            The agent can spawn session threads.

            - `type: "enabled"`

            - `inline_agents: BetaManagedAgentsMultiagentInlineAgents`

              Whether the agent can define inline agents, which are not saved, when it spawns session threads.

              - `BetaManagedAgentsMultiagentInlineAgentsEnabled object`

                The agent can define inline agents.

                - `type: "enabled"`

              - `BetaManagedAgentsMultiagentInlineAgentsDisabled object`

                The agent cannot define inline agents.

                - `type: "disabled"`

            - `predefined_agents: array of BetaManagedAgentsSessionThreadAgent`

              Full `agent` definitions of the predefined agents, which are saved agents that this agent can spawn as session threads.

              - `type: "agent"`

              - `id: string`

              - `description: string or null`

              - `execution_identity: BetaManagedAgentsExecutionIdentity`

                Execution principal snapshotted from the agent at session creation. Always present; `{"type": "service_account"}` when runs carry no customer-named principal.

              - `mcp_servers: array of BetaManagedAgentsMCPServerURLDefinition`

              - `model: BetaManagedAgentsModelConfig`

                Model identifier and configuration.

              - `name: string`

              - `skills: array of BetaManagedAgentsAnthropicSkill or BetaManagedAgentsCustomSkill`

              - `system: string or null`

              - `tools: array of BetaManagedAgentsAgentToolset20260401 or BetaManagedAgentsMCPToolset or BetaManagedAgentsCustomTool`

              - `version: number`

                format: int32

          - `BetaManagedAgentsMultiagentSubagentsDisabled object`

            The agent cannot spawn session threads.

            - `type: "disabled"`

        - `workflows: BetaManagedAgentsSessionMultiagentWorkflows`

          Whether the agent can start workflow runs.

          - `BetaManagedAgentsSessionMultiagentWorkflowsEnabled object`

            The agent can start workflow runs.

            - `type: "enabled"`

            - `inline_agents: BetaManagedAgentsMultiagentInlineAgents`

              Whether a run's plan can define inline agents, which are not saved.

            - `predefined_agents: array of BetaManagedAgentsSessionThreadAgent`

              Full `agent` definitions of the predefined agents, which are saved agents that a run's plan can use.

              - `type: "agent"`

              - `id: string`

              - `description: string or null`

              - `execution_identity: BetaManagedAgentsExecutionIdentity`

                Execution principal snapshotted from the agent at session creation. Always present; `{"type": "service_account"}` when runs carry no customer-named principal.

              - `mcp_servers: array of BetaManagedAgentsMCPServerURLDefinition`

              - `model: BetaManagedAgentsModelConfig`

                Model identifier and configuration.

              - `name: string`

              - `skills: array of BetaManagedAgentsAnthropicSkill or BetaManagedAgentsCustomSkill`

              - `system: string or null`

              - `tools: array of BetaManagedAgentsAgentToolset20260401 or BetaManagedAgentsMCPToolset or BetaManagedAgentsCustomTool`

              - `version: number`

                format: int32

          - `BetaManagedAgentsMultiagentWorkflowsDisabled object`

            The agent cannot start workflow runs.

            - `type: "disabled"`

    - `name: string`

    - `skills: array of BetaManagedAgentsAnthropicSkill or BetaManagedAgentsCustomSkill`

      - `BetaManagedAgentsAnthropicSkill object`

        A resolved Anthropic-managed skill.

      - `BetaManagedAgentsCustomSkill object`

        A resolved user-created custom skill.

    - `system: string or null`

    - `tools: array of BetaManagedAgentsAgentToolset20260401 or BetaManagedAgentsMCPToolset or BetaManagedAgentsCustomTool`

      - `BetaManagedAgentsAgentToolset20260401 object`

      - `BetaManagedAgentsMCPToolset object`

      - `BetaManagedAgentsCustomTool object`

        A custom tool as returned in API responses.

    - `version: number`

      format: int32

  - `archived_at: string or null`

    When the session was archived. Null if not archived.

    format: date-time

  - `async_tools: BetaManagedAgentsSessionAsyncTools`

    Whether the agent can keep working and respond to messages while its tool calls run.

    - `BetaManagedAgentsSessionAsyncToolsEnabled object`

      The agent can keep working while its tool calls run.

      - `type: "enabled"`

    - `BetaManagedAgentsSessionAsyncToolsDisabled object`

      The agent waits for the results of its tool calls before resuming work.

      - `type: "disabled"`

  - `budget: BetaManagedAgentsBudgetLimit or null`

    The session's enforced spend ceiling, or null when no budget is set.

    - `type: "limit"`

    - `max_list_cost: BetaMonetaryAmount`

      Maximum list cost the session may accrue. List price is used regardless of any negotiated discount, so the cap fires at or before the point where the actual charge reaches this amount.

      - `amount: string`

        Amount in minor units of the currency, as an integer decimal string with no leading zeros: `"2500"` is $25.00 and `"50"` is fifty cents. The value is a string rather than a number so that no floating-point rounding is ever applied.

        maxLength: 19, pattern: ^(0|[1-9]\d*)$

      - `currency: BetaCurrency`

        Uppercase ISO 4217 currency code. Only `USD` is supported at present; the accepted set is closed and grows only when a new currency is priced.

  - `created_at: string`

    When the session was created, as an RFC 3339 timestamp.

    format: date-time

  - `environment_id: string`

  - `metadata: map[string]`

  - `outcome_evaluations: array of BetaManagedAgentsOutcomeEvaluationResource`

    Per-outcome evaluation state. One entry per `define_outcome` event sent to the session.

    - `type: "outcome_evaluation"`

    - `completed_at: string or null`

      When the outcome reached a terminal result. Null while `pending`/`running`/`evaluating`.

      format: date-time

    - `description: string`

      What the agent should produce.

    - `explanation: string or null`

      The grader's verdict text from the most recent evaluation. For `satisfied`, it explains why the criteria are met; for `needs_revision` (an intermediate verdict), what is missing; for `failed`, why the outcome is unrecoverable.

    - `iteration: number`

      0-indexed revision cycle the outcome is currently on.

      format: int32

    - `outcome_id: string`

      Server-generated `outc_` ID for this outcome.

    - `result: string`

      Current evaluation state. `pending` before the agent begins work; `running` while producing or revising; `evaluating` while the grader scores; `satisfied`/`max_iterations_reached`/`failed`/`interrupted` are terminal.

  - `resources: array of BetaManagedAgentsSessionResource`

    - `BetaManagedAgentsGitHubRepositoryResource object`

      - `type: "github_repository"`

      - `id: string`

      - `created_at: string`

        When the resource was created, as an RFC 3339 timestamp.

        format: date-time

      - `mount_path: string`

      - `updated_at: string`

        When the resource was last updated, as an RFC 3339 timestamp.

        format: date-time

      - `url: string`

      - `checkout: optional BetaManagedAgentsBranchCheckout or BetaManagedAgentsCommitCheckout or null`

        - `BetaManagedAgentsBranchCheckout object`

          - `type: "branch"`

          - `name: string`

            Branch name to check out.

            minLength: 1, maxLength: 255

        - `BetaManagedAgentsCommitCheckout object`

          - `type: "commit"`

          - `sha: string`

            Full commit SHA to check out.

            minLength: 7, maxLength: 64, pattern: ^[0-9a-fA-F]+$

    - `BetaManagedAgentsFileResource object`

      - `type: "file"`

      - `id: string`

      - `created_at: string`

        When the resource was created, as an RFC 3339 timestamp.

        format: date-time

      - `file_id: string`

      - `mount_path: string`

      - `updated_at: string`

        When the resource was last updated, as an RFC 3339 timestamp.

        format: date-time

    - `BetaManagedAgentsMemoryStoreResource object`

      A memory store attached to an agent session.

      - `type: "memory_store"`

      - `memory_store_id: string`

        The memory store ID (`memstore_...`). Must belong to the caller's organization and workspace.

        pattern: ^memstore_[a-zA-Z0-9_]+$

      - `access: optional "read_write" or "read_only" or null`

        Access mode for the mounted store. Defaults to `read_write`. `read_only` mounts the store as a read-only filesystem.

        - `"read_write"`

        - `"read_only"`

      - `description: optional string`

        Description of the memory store, snapshotted at attach time. Rendered into the agent's system prompt. Empty string when the store has no description.

      - `instructions: optional string or null`

        Per-attachment guidance for the agent on how to use this store. Rendered into the memory section of the system prompt. Maximum 4096 characters.

        maxLength: 4096

      - `mount_path: optional string or null`

        Filesystem path where the store is mounted in the session container, e.g. `/mnt/memory/user-preferences`. Derived from the store's name. Output-only.

      - `name: optional string or null`

        Display name of the memory store, snapshotted at attach time. Later edits to the store's name do not propagate to this resource.

  - `stats: BetaManagedAgentsSessionStats`

    Timing statistics for the session.

    - `active_seconds: optional number`

      Cumulative time in seconds the session spent in `running` status, summing each thread's own active time. Excludes idle time.

      format: double

    - `duration_seconds: optional number`

      Elapsed time since session creation in seconds. For terminated sessions, frozen at the final update.

      format: double

  - `status: "rescheduling" or "running" or "idle" or "terminated"`

    - `"rescheduling"`

      A transient error occurred and the session is retrying automatically.

    - `"running"`

      Agent is actively executing.

    - `"idle"`

      Agent is waiting for input, including user messages or tool confirmations. Sessions start in `idle`.

    - `"terminated"`

      Session has ended, either because it completed or because of an error.

  - `title: string or null`

  - `updated_at: string`

    When the session was last updated, as an RFC 3339 timestamp.

    format: date-time

  - `usage: BetaManagedAgentsSessionUsage`

    Cumulative usage for the session: tokens, active time, list cost, and server-executed tool requests.

    - `active_seconds: optional number`

      Cumulative time in seconds during which the session had at least one thread in `running` status. Overlapping activity from concurrent threads is counted once, unlike `stats.active_seconds`, which sums each thread's own active time. This is the duration the session's runtime cost is priced on.

      format: double

    - `cache_creation: optional BetaManagedAgentsCacheCreationUsage`

      Tokens used to create prompt cache entries, broken down by cache TTL.

      - `ephemeral_1h_input_tokens: optional number`

        Tokens used to create 1-hour ephemeral cache entries.

        format: int64

      - `ephemeral_5m_input_tokens: optional number`

        Tokens used to create 5-minute ephemeral cache entries.

        format: int64

    - `cache_read_input_tokens: optional number`

      Total tokens read from prompt cache.

      format: int64

    - `input_tokens: optional number`

      Total input tokens consumed across all turns.

      format: int64

    - `list_cost: optional BetaMonetaryAmount or null`

      Cumulative list cost of the session across all turns, priced at public list rates. Absent until cost tracking is available for the session.

    - `output_tokens: optional number`

      Total output tokens generated across all turns.

      format: int64

    - `server_tool_use: optional BetaManagedAgentsServerToolUsage or null`

      Cumulative server-executed tool usage across all turns. Absent until server-tool tracking is available for the session.

      - `web_fetch_requests: optional number`

        Number of server-executed web fetch requests.

        format: int32

      - `web_search_requests: optional number`

        Number of server-executed web search requests.

        format: int32

  - `vault_ids: array of string`

    Vault IDs attached to the session at creation. Empty when no vaults were supplied.

  - `deployment_id: optional string or null`

    Deployment ID when the session was created from a deployment reference. Null otherwise.
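
`budget.max_list_cost` and `usage.list_cost` both carry `amount` as a string of minor units. The following is a minimal sketch of handling such amounts without converting them to numbers, assuming `USD` (two minor-unit digits). The helpers `format_usd` and `amount_ge` are hypothetical. The session's `usage.list_cost` is the figure a budget is enforced against, so the final check compares it with `budget.max_list_cost`.

```bash
# Hypothetical helper: print a minor-unit amount as dollars, assuming USD.
format_usd() {
  local amount="$1" dollars
  # Reject empty input, non-digits, and leading zeros, as the schema pattern does.
  case $amount in
    '' | *[!0-9]* | 0?*) return 1 ;;
  esac
  [ "${#amount}" -le 19 ] || return 1
  # Left-pad to three digits so there is always a dollar part.
  while [ "${#amount}" -lt 3 ]; do amount="0$amount"; done
  dollars=${amount%??}
  printf '$%s.%s\n' "$dollars" "${amount#"$dollars"}"
}

# Hypothetical helper: succeed when amount $1 >= amount $2.
# With no leading zeros, the longer string is larger; equal lengths compare as text.
amount_ge() {
  if [ "${#1}" -ne "${#2}" ]; then
    [ "${#1}" -gt "${#2}" ]
  else
    [ "$1" = "$2" ] || [ "$1" \> "$2" ]
  fi
}

format_usd 2500 # $25.00
format_usd 50   # $0.50

# Illustrative values: list_cost 2500 against max_list_cost 2000.
if amount_ge 2500 2000; then echo "budget reached"; fi
```

String operations also avoid overflow: `amount` may have up to 19 digits, and some 19-digit values exceed the signed 64-bit range that shell arithmetic typically uses.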
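
`stats.active_seconds` and `usage.active_seconds` differ when threads run concurrently. This sketch contrasts the two counting rules on made-up intervals, assuming whole-second offsets from session creation. The helper names and input format are hypothetical, and the code illustrates the described behavior rather than the server's implementation.

```bash
# Hypothetical input format: one "start end" pair per line, in whole seconds.

# Sum every interval separately (the rule described for stats.active_seconds).
summed_seconds() {
  local total=0 start end
  while read -r start end; do
    total=$((total + end - start))
  done
  echo "$total"
}

# Count overlapping time once (the rule described for usage.active_seconds).
union_seconds() {
  sort -n | {
    total=0
    covered=0 # end of the time already counted
    while read -r start end; do
      # Skip the part of this interval that was already counted.
      if [ "$start" -lt "$covered" ]; then start=$covered; fi
      if [ "$end" -gt "$start" ]; then
        total=$((total + end - start))
        covered=$end
      fi
    done
    echo "$total"
  }
}

# Illustrative data: two threads overlap for 30 seconds, a third runs later.
printf '0 60\n30 90\n120 150\n' | summed_seconds # 150
printf '0 60\n30 90\n120 150\n' | union_seconds  # 120
```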

## Example

```bash
# Requires SESSION_ID and ANTHROPIC_API_KEY to be set in the environment.
curl "https://api.anthropic.com/v1/sessions/$SESSION_ID" \
    -H 'anthropic-version: 2026-10-21' \
    -H 'anthropic-beta: managed-agents-2026-04-01' \
    -H "Authorization: Bearer $ANTHROPIC_API_KEY"
```

### Response (200)

```json
{
  "id": "sesn_011CZkZAtmR3yMPDzynEDxu7",
  "agent": {
    "id": "agent_011CZkYpogX7uDKUyvBTophP",
    "description": "A general-purpose starter agent.",
    "execution_identity": {
      "type": "service_account"
    },
    "mcp_servers": [
      {
        "name": "example-mcp",
        "type": "url",
        "url": "https://example-server.modelcontextprotocol.io/sse"
      }
    ],
    "model": {
      "id": "claude-opus-5-5",
      "effort": {
        "type": "low"
      },
      "inference_geo": "inference_geo",
      "speed": "standard"
    },
    "multiagent": null,
    "name": "My First Agent",
    "skills": [
      {
        "skill_id": "xlsx",
        "type": "anthropic",
        "version": "1"
      },
      {
        "skill_id": "skill_011CZkZFNu9hAbo3jZPRgTmx",
        "type": "custom",
        "version": "2"
      }
    ],
    "system": "You are a general-purpose agent that can research, write code, run commands, and use connected tools to complete the user's task end to end.",
    "tools": [
      {
        "configs": [],
        "default_config": {
          "enabled": true,
          "permission_policy": {
            "type": "always_ask"
          }
        },
        "type": "agent_toolset_20260401"
      }
    ],
    "type": "agent",
    "version": 1
  },
  "archived_at": null,
  "async_tools": {
    "type": "disabled"
  },
  "budget": null,
  "created_at": "2026-03-15T10:00:00Z",
  "environment_id": "env_011CZkZ9X2dpNyB7HsEFoRfW",
  "metadata": {},
  "outcome_evaluations": [
    {
      "completed_at": "2026-03-15T10:02:31Z",
      "description": "Produce a 2-page summary as summary.md",
      "explanation": "All five sections present with inline citations.",
      "iteration": 0,
      "outcome_id": "outc_011CZkZRSw2kEfs6ncTVmjxP",
      "result": "satisfied",
      "type": "outcome_evaluation"
    }
  ],
  "resources": [
    {
      "id": "sesrsc_011CZkZBJq5dWxk9fVLNcPht",
      "created_at": "2026-03-15T10:00:00Z",
      "file_id": "file_011CNha8iCJcU1wXNR6q4V8w",
      "mount_path": "/uploads/receipt.pdf",
      "type": "file",
      "updated_at": "2026-03-15T10:00:00Z"
    },
    {
      "id": "sesrsc_011CZkZCKr6eXym1gWMPdQiu",
      "created_at": "2026-03-15T10:00:00Z",
      "mount_path": "/workspace/example-repo",
      "type": "github_repository",
      "updated_at": "2026-03-15T10:00:00Z",
      "url": "https://github.com/example-org/example-repo",
      "checkout": {
        "name": "main",
        "type": "branch"
      }
    }
  ],
  "stats": {
    "active_seconds": 0,
    "duration_seconds": 0
  },
  "status": "idle",
  "title": "Order #1234 inquiry",
  "type": "session",
  "updated_at": "2026-03-15T10:00:00Z",
  "usage": {
    "active_seconds": 0,
    "cache_creation": {
      "ephemeral_1h_input_tokens": 0,
      "ephemeral_5m_input_tokens": 0
    },
    "cache_read_input_tokens": 0,
    "input_tokens": 0,
    "list_cost": {
      "amount": "2500",
      "currency": "USD"
    },
    "output_tokens": 0,
    "server_tool_use": {
      "web_fetch_requests": 0,
      "web_search_requests": 3
    }
  },
  "vault_ids": [
    "vlt_011CZkZDLs7fYzm1hXNPeRjv"
  ],
  "deployment_id": "deployment_id"
}
```
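
The response above has `"multiagent": null`. As an illustrative sketch assembled from the schema, a `multiagent_20261001` value with an advisor, inline subagents, and workflows disabled might look like this. The advisor model ID is a placeholder; the model must be permitted as an advisor for the agent's model.

```json
{
  "type": "multiagent_20261001",
  "advisor": {
    "type": "enabled",
    "model": "<advisor-model-id>"
  },
  "subagents": {
    "type": "enabled",
    "inline_agents": {
      "type": "enabled"
    },
    "predefined_agents": []
  },
  "workflows": {
    "type": "disabled"
  }
}
```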
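
The `status` field can be polled to wait until the agent stops working. This is a minimal sketch, assuming `jq` is installed and `ANTHROPIC_API_KEY` is set. The function names, the 5-second interval, and the 120-attempt limit are hypothetical choices, not API requirements.

```bash
# Hypothetical helper: print the session's status field (assumes jq is installed).
get_session_status() {
  curl -fsS "https://api.anthropic.com/v1/sessions/$1" \
      -H 'anthropic-version: 2026-10-21' \
      -H 'anthropic-beta: managed-agents-2026-04-01' \
      -H "Authorization: Bearer $ANTHROPIC_API_KEY" |
    jq -r '.status'
}

# Hypothetical helper: poll until the status is idle or terminated.
# Arguments: session ID, interval in seconds (assumed 5), max attempts (assumed 120).
# Returns 0 and prints the status, 1 on an error, or 2 when attempts run out.
wait_for_session() {
  local id="$1" interval="${2:-5}" max="${3:-120}" attempt=0 state
  while [ "$attempt" -lt "$max" ]; do
    state=$(get_session_status "$id") || return 1
    case $state in
      idle | terminated)
        echo "$state"
        return 0
        ;;
      running | rescheduling)
        # rescheduling is retried automatically, so keep waiting.
        sleep "$interval"
        ;;
      *)
        # Also reached when a failed request leaves the status empty.
        echo "unexpected status: '$state'" >&2
        return 1
        ;;
    esac
    attempt=$((attempt + 1))
  done
  return 2
}
```

Call it as `wait_for_session "$SESSION_ID"`. Because sessions start in `idle`, a call made before the agent has begun working returns immediately, so `idle` alone does not mean the task is finished.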
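
Each entry in `outcome_evaluations` reports its own `result`. One possible way to check whether every outcome has finished is sketched here. The helper names are hypothetical, and treating any unlisted value as non-terminal is an assumption.

```bash
# Hypothetical helper: succeed only for the four terminal results.
is_terminal_result() {
  case $1 in
    satisfied | max_iterations_reached | failed | interrupted) return 0 ;;
    *) return 1 ;; # pending, running, evaluating, or (assumed) any unlisted value
  esac
}

# Hypothetical helper: read one result per line from stdin and succeed
# when all of them are terminal. Empty input also succeeds.
all_outcomes_terminal() {
  local result
  while read -r result; do
    is_terminal_result "$result" || return 1
  done
  return 0
}

# Illustrative values: one outcome is still being graded.
if printf 'satisfied\nevaluating\n' | all_outcomes_terminal; then
  echo "all outcomes finished"
else
  echo "still in progress"
fi
```

With `jq` installed and a response saved to a hypothetical `session.json`, the input can come from `jq -r '.outcome_evaluations[].result' session.json`. Terminal does not imply success: only `satisfied` means the criteria were met.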

## Example (Claude Platform on AWS)

```bash
# Signs the request with AWS SigV4; --aws-sigv4 requires curl 7.75.0 or later.
curl "https://aws-external-anthropic.$AWS_REGION.api.aws/v1/sessions/$SESSION_ID" \
    -H 'anthropic-version: 2026-10-21' \
    -H 'anthropic-beta: managed-agents-2026-04-01' \
    --aws-sigv4 "aws:amz:$AWS_REGION:aws-external-anthropic" \
    --user "$AWS_ACCESS_KEY_ID:$AWS_SECRET_ACCESS_KEY" \
    -H "x-amz-security-token: $AWS_SESSION_TOKEN" \
    -H "anthropic-workspace-id: $ANTHROPIC_AWS_WORKSPACE_ID"
```

## Example (Google Cloud, Anthropic managed)

```bash
# Authenticates with an access token from Application Default Credentials.
curl "https://claude.googleapis.com/v1/projects/$ANTHROPIC_GOOGLE_CLOUD_PROJECT/locations/global/workspaces/$ANTHROPIC_GOOGLE_CLOUD_WORKSPACE_ID/invoke/v1/sessions/$SESSION_ID" \
    -H 'anthropic-version: 2026-10-21' \
    -H 'anthropic-beta: managed-agents-2026-04-01' \
    -H "Authorization: Bearer $(gcloud auth application-default print-access-token)"
```