---
title: Get Session Resource
url: https://platform.claude.com/docs/en/api/beta/sessions/resources/retrieve
---

# Get Session Resource

**GET** `/v1/sessions/{session_id}/resources/{resource_id}`

Retrieves a single resource attached to a session: a GitHub repository, a file, or a memory store.

## Path parameters

- `session_id: string`

  ID of the session the resource is attached to.

- `resource_id: string`

  ID of the resource to retrieve.
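
The sketch below shows how the two parameters slot into the request path. The helper name `session_resource_path` and the session ID `example-session` are hypothetical, and the sketch assumes both IDs are already URL-safe, so it does no percent-encoding.

```bash
# Hypothetical helper: prints the request path for a session ID and resource ID.
# Assumption: both IDs are URL-safe, so no percent-encoding is applied.
session_resource_path() {
  # Reject empty IDs, which would produce a malformed path.
  if [ -z "${1:-}" ] || [ -z "${2:-}" ]; then
    echo "session_id and resource_id are required" >&2
    return 1
  fi
  printf '/v1/sessions/%s/resources/%s\n' "$1" "$2"
}

# "example-session" is a placeholder, not a real session ID.
session_resource_path "example-session" "sesrsc_011CZkZCKr6eXym1gWMPdQiu"
# prints /v1/sessions/example-session/resources/sesrsc_011CZkZCKr6eXym1gWMPdQiu
```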

## Headers

- `"anthropic-version": optional string`

  The version of the Claude API you want to use.

  For details and version history, see [API versioning](https://platform.claude.com/docs/en/api/versioning?sdk=http).

- `"anthropic-beta": optional array of AnthropicBeta`

  Although the header is typed as optional, this endpoint is in beta, so requests must include `managed-agents-2026-04-01` in it.

  - `string`

  - `"computer-use-2024-10-22"`

  - `"computer-use-2025-01-24"`

  - `"output-128k-2025-02-19"`

  - `"mcp-client-2025-04-04"`

  - `"mcp-client-2025-11-20"`

  - `"dev-full-thinking-2025-05-14"`

  - `"interleaved-thinking-2025-05-14"`

  - `"code-execution-2025-05-22"`

  - `"context-1m-2025-08-07"`

  - `"context-management-2025-06-27"`

  - `"model-context-window-exceeded-2025-08-26"`

  - `"fast-mode-2026-02-01"`

  - `"output-300k-2026-03-24"`

  - `"user-profiles-2026-03-24"`

  - `"user-profiles-2026-08-18"`

  - `"user-profiles-2026-09-04"`

  - `"advisor-tool-2026-03-01"`

  - `"managed-agents-2026-04-01"`

  - `"dreaming-2026-04-21"`

  - `"thinking-token-count-2026-05-13"`

  - `"server-side-fallback-2026-06-01"`

  - `"server-side-fallback-2026-07-01"`

  - `"fallback-credit-2026-06-01"`

  - `"fallback-credit-2026-07-01"`

  - `"agent-memory-2026-07-22"`

  - `"mid-conversation-tool-changes-2026-07-01"`

  - `"compact-2026-01-12"`

  - `"computer-use-2025-11-24"`

  - `"mcp-tunnels-2026-06-22"`

  - `"structured-outputs-2025-11-13"`

  - `"task-budgets-2026-03-13"`

  - `"thinking-display-updates-2026-08-18"`

  - `"mid-conversation-output-config-2026-07-01"`

  - `"thinking-binding-controls-2026-08-01"`

  - `"mid-conversation-system-clear-at-2026-08-21"`

  - `"compact-2026-09-04"`

  - `"inline-tools-2026-09-15"`

  - `"mcp-client-2026-09-15"`

  - `"ce-plugins-2026-09-01"`

  - `"spend-limit-reads-2026-09-26"`

  - `"telemetry-destinations-2026-08-11"`

  - `"webhooks-2026-10-07"`

  - `"admin-user-sign-out-2026-10-08"`

  - `"message-threads-2026-08-12"`

  - `"analytics-usage-cost-2026-08-24"`

  - `"experimental-claude-tag-2026-10-21"`

  - `"admin-ip-allowlist-2026-10-22"`

  - `"ce-claude-code-managed-settings-2026-10-06"`

  - `"ce-connectors-2026-09-16"`

  - `"ce-project-tags-2026-10-09"`

  - `"efs-2026-10-01"`

  - `"google-managed-data-controls-2026-09-01"`

  - `"mcp-client-2026-11-21"`

  - `"platform-efs-attestation-2026-11-05"`

  - `"resumption-2026-10-08"`

  - `"thinking-display-titles-2026-12-01"`

  - `"user-profiles-billing-2026-10-01"`

- `"anthropic-workspace-id": optional string`

  Selects the Workspace for this request. The value is a Workspace ID (for example, `wrkspc_011CZkZaBF1tNoB5wlCeusgy`).

  Needed only for credentials that can act on more than one Workspace. A credential that belongs to a specific Workspace may omit this header; if the header is sent, its value must match that Workspace.
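
The header rules above can be sketched as a small function that always sends the required beta and adds the Workspace header only when one is configured. The function name `build_headers` and the variable `WORKSPACE_ID` are hypothetical, and the sketch assumes that multiple beta values are joined with commas in a single header.

```bash
# Hypothetical helper: prints one header per line.
# Any arguments are treated as extra beta names.
build_headers() {
  # This beta is required for the endpoint.
  betas='managed-agents-2026-04-01'
  # Assumption: additional betas are comma-separated in the same header.
  for extra in "$@"; do
    betas="$betas,$extra"
  done

  echo 'anthropic-version: 2026-10-21'
  echo "anthropic-beta: $betas"

  # WORKSPACE_ID is a hypothetical variable; skip the header when it is unset or empty.
  if [ -n "${WORKSPACE_ID:-}" ]; then
    echo "anthropic-workspace-id: $WORKSPACE_ID"
  fi
}

build_headers
```

Printing one header per line lets you pipe the output into `curl -H @-`, which reads headers from standard input in curl 7.55.0 and later. Authentication headers are left out because they differ by platform.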

## Returns

One of the following objects, distinguished by its `type` field.

- `BetaManagedAgentsGitHubRepositoryResource object`

  - `type: "github_repository"`

  - `id: string`

  - `created_at: string`

    Creation time, as an RFC 3339 timestamp.

    format: date-time

  - `mount_path: string`

  - `updated_at: string`

    Last update time, as an RFC 3339 timestamp.

    format: date-time

  - `url: string`

  - `checkout: optional BetaManagedAgentsBranchCheckout or BetaManagedAgentsCommitCheckout or null`

    - `BetaManagedAgentsBranchCheckout object`

      - `type: "branch"`

      - `name: string`

        Branch name to check out.

        minLength: 1, maxLength: 255

    - `BetaManagedAgentsCommitCheckout object`

      - `type: "commit"`

      - `sha: string`

        Full commit SHA to check out.

        minLength: 7, maxLength: 64, pattern: `^[0-9a-fA-F]+$`

- `BetaManagedAgentsFileResource object`

  - `type: "file"`

  - `id: string`

  - `created_at: string`

    Creation time, as an RFC 3339 timestamp.

    format: date-time

  - `file_id: string`

  - `mount_path: string`

  - `updated_at: string`

    Last update time, as an RFC 3339 timestamp.

    format: date-time

- `BetaManagedAgentsMemoryStoreResource object`

  A memory store attached to an agent session.

  - `type: "memory_store"`

  - `memory_store_id: string`

    The memory store ID (`memstore_...`). Must belong to the caller's organization and workspace.

    pattern: `^memstore_[a-zA-Z0-9_]+$`

  - `access: optional "read_write" or "read_only" or null`

    Access mode for the mounted store. Defaults to `read_write`. `read_only` mounts the store as a read-only filesystem.

    - `"read_write"`

    - `"read_only"`

  - `description: optional string`

    Description of the memory store, snapshotted at attach time. Rendered into the agent's system prompt. Empty string when the store has no description.

  - `instructions: optional string or null`

    Per-attachment guidance telling the agent how to use this store. Rendered into the memory section of the system prompt. Maximum 4096 characters.

    maxLength: 4096

  - `mount_path: optional string or null`

    Filesystem path where the store is mounted in the session container, e.g. `/mnt/memory/user-preferences`. Derived from the store's name. Output-only.

  - `name: optional string or null`

    Display name of the memory store, snapshotted at attach time. Later edits to the store's name do not propagate to this resource.
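
The sketch below turns parts of the schema above into checks a client could run: branching on `type`, matching the documented ID and SHA patterns, and applying the `access` default. All four function names are hypothetical, and treating a missing or `null` `access` as `read_write` is an assumption drawn from the stated default.

```bash
# Hypothetical helper: names the field that identifies each variant's source.
source_field() {
  case "$1" in
    github_repository) echo url ;;
    file)              echo file_id ;;
    memory_store)      echo memory_store_id ;;
    *)                 return 1 ;;  # type not listed in this schema
  esac
}

# Hypothetical helper: succeeds for 7 to 64 hexadecimal characters.
is_commit_sha() {
  printf '%s\n' "$1" | LC_ALL=C grep -Eq '^[0-9a-fA-F]{7,64}$'
}

# Hypothetical helper: succeeds when the ID matches the documented pattern.
is_memory_store_id() {
  printf '%s\n' "$1" | LC_ALL=C grep -Eq '^memstore_[a-zA-Z0-9_]+$'
}

# Hypothetical helper. Assumption: a missing or null access means read_write.
effective_access() {
  case "${1:-}" in
    ''|null) echo read_write ;;
    *)       echo "$1" ;;
  esac
}

source_field memory_store   # prints memory_store_id
effective_access null       # prints read_write
```

Check `type` before reading other fields, because the variants do not share one shape. For example, the memory store object lists no `id`, `created_at`, or `updated_at`.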

## Example

```bash
# Requires SESSION_ID, RESOURCE_ID, and ANTHROPIC_API_KEY to be set.
curl "https://api.anthropic.com/v1/sessions/$SESSION_ID/resources/$RESOURCE_ID" \
    -H 'anthropic-version: 2026-10-21' \
    -H 'anthropic-beta: managed-agents-2026-04-01' \
    -H "Authorization: Bearer $ANTHROPIC_API_KEY"
```

### Response (200)

```json
{
  "id": "sesrsc_011CZkZCKr6eXym1gWMPdQiu",
  "created_at": "2026-03-15T10:00:00Z",
  "mount_path": "/workspace/example-repo",
  "type": "github_repository",
  "updated_at": "2026-03-15T10:00:00Z",
  "url": "https://github.com/example-org/example-repo",
  "checkout": {
    "name": "main",
    "type": "branch"
  }
}
```
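
To read the nested `checkout` union from a response like this one, a minimal sketch could branch on its `type`. It assumes `jq` is installed; the function name `checkout_ref` and its output strings are hypothetical.

```bash
# Hypothetical helper: reads a resource as JSON on stdin and summarizes its checkout.
# Assumption: jq is installed. Prints nothing for non-repository resources.
checkout_ref() {
  jq -r '
    if .type != "github_repository" then empty
    elif .checkout == null then "no checkout"
    elif .checkout.type == "branch" then "branch " + .checkout.name
    else "commit " + .checkout.sha
    end'
}
```

Piping the response above into `checkout_ref` prints `branch main`. The `null` test also covers an absent `checkout`, since `jq` evaluates a missing key to `null`.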

## Example (Claude Platform on AWS)

```bash
# Signs the request with AWS Signature Version 4 using the AWS_* credentials.
curl "https://aws-external-anthropic.$AWS_REGION.api.aws/v1/sessions/$SESSION_ID/resources/$RESOURCE_ID" \
    -H 'anthropic-version: 2026-10-21' \
    -H 'anthropic-beta: managed-agents-2026-04-01' \
    --aws-sigv4 "aws:amz:$AWS_REGION:aws-external-anthropic" \
    --user "$AWS_ACCESS_KEY_ID:$AWS_SECRET_ACCESS_KEY" \
    -H "x-amz-security-token: $AWS_SESSION_TOKEN" \
    -H "anthropic-workspace-id: $ANTHROPIC_AWS_WORKSPACE_ID"
```

## Example (Google Cloud, Anthropic managed)

```bash
# Authenticates with an access token from Application Default Credentials.
curl "https://claude.googleapis.com/v1/projects/$ANTHROPIC_GOOGLE_CLOUD_PROJECT/locations/global/workspaces/$ANTHROPIC_GOOGLE_CLOUD_WORKSPACE_ID/invoke/v1/sessions/$SESSION_ID/resources/$RESOURCE_ID" \
    -H 'anthropic-version: 2026-10-21' \
    -H 'anthropic-beta: managed-agents-2026-04-01' \
    -H "Authorization: Bearer $(gcloud auth application-default print-access-token)"
```
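
The three request examples share the same path suffix and differ in base URL and authentication. A sketch of the URL selection, using the prefixes shown in those examples, might look like this. The function name `resource_url`, the platform labels (`anthropic`, `aws`, `gcp`), and the sample IDs are hypothetical.

```bash
# Hypothetical helper: resource_url PLATFORM SESSION_ID RESOURCE_ID
# Assumption: the platform labels are invented for this sketch.
resource_url() {
  case "$1" in
    anthropic)
      base="https://api.anthropic.com" ;;
    aws)
      base="https://aws-external-anthropic.${AWS_REGION}.api.aws" ;;
    gcp)
      # The project and Workspace are part of the URL on Google Cloud.
      base="https://claude.googleapis.com/v1/projects/${ANTHROPIC_GOOGLE_CLOUD_PROJECT}/locations/global/workspaces/${ANTHROPIC_GOOGLE_CLOUD_WORKSPACE_ID}/invoke" ;;
    *)
      return 1 ;;  # unknown platform label
  esac
  printf '%s/v1/sessions/%s/resources/%s\n' "$base" "$2" "$3"
}

# The two IDs below are placeholders.
resource_url anthropic example-session example-resource
# prints https://api.anthropic.com/v1/sessions/example-session/resources/example-resource
```

The helper builds only the URL; each platform still needs the authentication flags from its own example.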