---
title: Get Session Thread (Amazon Bedrock)
url: https://platform.claude.com/docs/en/api/beta/bedrock/sessions/threads/retrieve
---

# Get Session Thread (Amazon Bedrock)

**GET** `/anthropic/v1/sessions/{session_id}/threads/{thread_id}`

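Retrieve a single execution thread of a session, including its agent snapshot, status, timing statistics, and token usage.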

## Path parameters

- `session_id: string`

  Unique identifier of the session the thread belongs to.

- `thread_id: string`

  Unique identifier of the thread to retrieve.
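
A minimal sketch of filling in the two path parameters. It assumes that `thread_id` follows the pattern documented for the returned thread's `id`; the helper `thread_path` and both example IDs are hypothetical.

```python
import re
from urllib.parse import quote

# Pattern documented for a thread's `id`. Assumption: the path parameter uses the same format.
THREAD_ID_PATTERN = re.compile(r"^sthr_(local_)?01[1-9A-HJ-NP-Za-km-z]{22}$")


def thread_path(session_id: str, thread_id: str) -> str:
    """Hypothetical helper: build the request path for one thread."""
    if not THREAD_ID_PATTERN.fullmatch(thread_id):
        raise ValueError(f"malformed thread ID: {thread_id!r}")
    # Percent-encode each segment so a stray "/" cannot change the route.
    session = quote(session_id, safe="")
    thread = quote(thread_id, safe="")
    return f"/anthropic/v1/sessions/{session}/threads/{thread}"


# Hypothetical IDs, for illustration only.
example_thread_id = "sthr_01" + "A" * 22
print(thread_path("SESSION_ID", example_thread_id))
```

Checking the format locally catches typos before a request is sent, but a well-formed ID can still refer to a thread that does not exist.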

## Headers

- `"anthropic-version": optional string`

  The version of the Claude API you want to use.

  Read more about [versioning and our version history](https://platform.claude.com/docs/en/api/versioning?sdk=http).

- `"anthropic-beta": optional array of AnthropicBeta`

  This endpoint is in beta: although the header is typed as optional, requests must include `managed-agents-2026-04-01` in it.

  - `string`

  - `"computer-use-2024-10-22"`

  - `"computer-use-2025-01-24"`

  - `"output-128k-2025-02-19"`

  - `"mcp-client-2025-04-04"`

  - `"mcp-client-2025-11-20"`

  - `"dev-full-thinking-2025-05-14"`

  - `"interleaved-thinking-2025-05-14"`

  - `"code-execution-2025-05-22"`

  - `"context-1m-2025-08-07"`

  - `"context-management-2025-06-27"`

  - `"model-context-window-exceeded-2025-08-26"`

  - `"fast-mode-2026-02-01"`

  - `"output-300k-2026-03-24"`

  - `"user-profiles-2026-03-24"`

  - `"user-profiles-2026-08-18"`

  - `"user-profiles-2026-09-04"`

  - `"advisor-tool-2026-03-01"`

  - `"managed-agents-2026-04-01"`

  - `"dreaming-2026-04-21"`

  - `"thinking-token-count-2026-05-13"`

  - `"server-side-fallback-2026-06-01"`

  - `"server-side-fallback-2026-07-01"`

  - `"fallback-credit-2026-06-01"`

  - `"fallback-credit-2026-07-01"`

  - `"agent-memory-2026-07-22"`

  - `"mid-conversation-tool-changes-2026-07-01"`

  - `"compact-2026-01-12"`

  - `"computer-use-2025-11-24"`

  - `"mcp-tunnels-2026-06-22"`

  - `"structured-outputs-2025-11-13"`

  - `"task-budgets-2026-03-13"`

  - `"thinking-display-updates-2026-08-18"`

  - `"mid-conversation-output-config-2026-07-01"`

  - `"thinking-binding-controls-2026-08-01"`

  - `"mid-conversation-system-clear-at-2026-08-21"`

  - `"compact-2026-09-04"`

  - `"inline-tools-2026-09-15"`

  - `"mcp-client-2026-09-15"`

  - `"ce-plugins-2026-09-01"`

  - `"spend-limit-reads-2026-09-26"`

  - `"telemetry-destinations-2026-08-11"`

  - `"webhooks-2026-10-07"`

  - `"admin-user-sign-out-2026-10-08"`

  - `"message-threads-2026-08-12"`

  - `"analytics-usage-cost-2026-08-24"`

  - `"experimental-claude-tag-2026-10-21"`

  - `"admin-ip-allowlist-2026-10-22"`

  - `"ce-claude-code-managed-settings-2026-10-06"`

  - `"ce-connectors-2026-09-16"`

  - `"ce-project-tags-2026-10-09"`

  - `"efs-2026-10-01"`

  - `"google-managed-data-controls-2026-09-01"`

  - `"mcp-client-2026-11-21"`

  - `"platform-efs-attestation-2026-11-05"`

  - `"resumption-2026-10-08"`

  - `"thinking-display-titles-2026-12-01"`

  - `"user-profiles-billing-2026-10-01"`

## Returns

- `BetaManagedAgentsBedrockSessionThread object`

  An execution thread within a `session` on Amazon Bedrock. Each session has one primary thread plus zero or more child threads.

  - `type: "session_thread"`

  - `id: string`

    Unique identifier for this thread.

    pattern: `^sthr_(local_)?01[1-9A-HJ-NP-Za-km-z]{22}$`

  - `agent: BetaManagedAgentsBedrockSessionThreadAgentEntry`

    Resolved agent definition for this thread. Snapshot of the agent at thread creation time.

    - `BetaManagedAgentsBedrockSessionThreadAgent object`

      Resolved `agent` definition for a single `session_thread` on Amazon Bedrock. Snapshot of the agent at thread creation time. The multiagent roster is not repeated here; read it from the session's `agent`.

      - `type: "agent"`

      - `id: string`

        Unique identifier of the agent.

      - `description: string or null`

        Description of what the agent does. Null if unset.

      - `mcp_servers: array of BetaManagedAgentsGatewayMCPServer`

        MCP servers the agent connects to.

        - `BetaManagedAgentsAWSAgentCoreGatewayMCPServer object`

          MCP server connection through an Amazon Bedrock AgentCore gateway, as returned in API responses.

          - `type: "aws_agentcore_gateway"`

          - `gateway_arn: string`

            ARN of the gateway.

          - `name: string`

            Unique name of this server, referenced by `mcp_toolset` configurations.

      - `model: BetaManagedAgentsModelConfig`

        Model the agent uses.

        - `id: BetaManagedAgentsModel`

          The model that powers the agent.

          See [models](https://docs.anthropic.com/en/docs/models-overview) for additional details and options.

          - `"claude-opus-5-6"`

            Powerful intelligence for coding, knowledge work, and long-running agents

          - `"claude-sonnet-5-6"`

            Efficient model for coding and agents

          - `"claude-fable-5-2"`

            Built for the most ambitious work in coding, enterprise workflows, and the sciences

          - `"claude-haiku-5-5"`

            Fastest model for high-volume, real-time tasks

          - `"claude-sonnet-5-5"`

            Efficient model for coding and agents

          - `"claude-opus-5-5"`

            Powerful intelligence for coding, knowledge work, and long-running agents

          - `"claude-fable-5-1"`

            Frontier intelligence for ambitious tasks across coding, scientific discovery, and enterprise workflows

          - `"claude-sonnet-5"`

            Efficient model for coding and agents

          - `"claude-fable-5"`

            Next generation of intelligence for the hardest knowledge work and coding problems

          - `"claude-opus-5"`

            Powerful intelligence for long-running agents and coding

          - `"claude-opus-4-8"`

            Powerful intelligence for long-running agents and coding

          - `"claude-opus-4-7"`

            Powerful intelligence for long-running agents and coding

          - `"claude-opus-4-6"`

            Powerful intelligence for long-running agents and coding

          - `"claude-sonnet-4-6"`

            Best combination of speed and intelligence

          - `"claude-haiku-4-5"`

          - `"claude-haiku-4-5-20251001"`

          - `"claude-opus-4-5"`

            **Deprecated**: Will reach end-of-life on January 22, 2027. Please migrate to `claude-opus-5-5`. See [model deprecations](https://docs.anthropic.com/en/docs/resources/model-deprecations) for more information.

            Powerful intelligence for long-running agents and coding

          - `"claude-opus-4-5-20251101"`

            **Deprecated**: Will reach end-of-life on January 22, 2027. Please migrate to `claude-opus-5-5`. See [model deprecations](https://docs.anthropic.com/en/docs/resources/model-deprecations) for more information.

            Powerful intelligence for long-running agents and coding

          - `string`

        - `effort: optional BetaManagedAgentsEffortLow or BetaManagedAgentsEffortMedium or BetaManagedAgentsEffortHigh or 2 more`

          How hard Claude works on each inference call. One of `low`, `medium`, `high`, `xhigh`, or `max`. Although typed as optional, it is always present: when not supplied, it resolves to the per-model default at save time.

          - `BetaManagedAgentsEffortLow object`

            Low effort. Favors latency over reasoning depth.

            - `type: "low"`

          - `BetaManagedAgentsEffortMedium object`

            Medium effort. Balances latency and reasoning depth.

            - `type: "medium"`

          - `BetaManagedAgentsEffortHigh object`

            High effort. Favors reasoning depth.

            - `type: "high"`

          - `BetaManagedAgentsEffortXHigh object`

            Extra-high effort. Not all models accept this level.

            - `type: "xhigh"`

          - `BetaManagedAgentsEffortMax object`

            Maximum effort. Favors reasoning depth over latency.

            - `type: "max"`

        - `inference_geo: optional string`

          Geographic region for model inference. When unset, requests fall back to the workspace's `default_inference_geo`.

        - `speed: optional "standard" or "fast"`

          Inference speed mode. `fast` provides significantly faster output token generation at premium pricing. Defaults to `standard`. Not all models support `fast`; invalid combinations are rejected at create time.

          - `"standard"`

          - `"fast"`

      - `name: string`

        Human-readable name of the agent.

      - `skills: array of BetaManagedAgentsSandboxSkill`

        Folders of skills available to the agent, with `{session_id}` filled in (except in `s3_uri`, where it is returned as written).

        - `BetaManagedAgentsSandboxPathSkill object`

          A folder in the session's sandbox that contains skills, as returned in API responses.

          - `type: "sandbox_path"`

          - `path: string`

            Absolute path of the folder.

        - `BetaManagedAgentsS3MountSkill object`

          An S3 folder that contains skills, as returned in API responses.

          - `type: "s3_mount"`

          - `mount_path: string`

            Where the folder is mounted in the sandbox.

          - `region: string`

            AWS Region of the bucket.

          - `s3_uri: string`

            The S3 folder, with exactly one trailing `/`. `{session_id}` is returned as written.

      - `system: string or null`

        System prompt. Null if unset.

      - `tools: array of BetaManagedAgentsBedrockAgentTool`

        Tool configurations available to the agent.

        - `BetaManagedAgentsAgentToolset20260401 object`

          - `type: "agent_toolset_20260401"`

          - `configs: array of BetaManagedAgentsAgentToolConfig`

            - `BetaManagedAgentsBashToolConfig object`

              Configuration for the bash tool.

              - `type: "bash"`

              - `enabled: boolean`

              - `name: "bash"`

              - `permission_policy: BetaManagedAgentsAlwaysAllowPolicy or BetaManagedAgentsAlwaysAskPolicy or BetaManagedAgentsAutoPolicy`

                Permission policy for tool execution.

                - `BetaManagedAgentsAlwaysAllowPolicy object`

                  Tool calls are automatically approved without user confirmation.

                  - `type: "always_allow"`

                - `BetaManagedAgentsAlwaysAskPolicy object`

                  Tool calls require user confirmation before execution.

                  - `type: "always_ask"`

                - `BetaManagedAgentsAutoPolicy object`

                  The server decides each tool call individually. Based on the tool, its input, and the session content so far, it allows calls it judges safe and denies calls it judges high-risk. A call it cannot judge evaluates to ask or, for some causes (for example, when the organization is out of credits or has reached a spend limit), to deny.

                  - `type: "auto"`

            - `BetaManagedAgentsEditToolConfig object`

              Configuration for the edit tool.

              - `type: "edit"`

              - `enabled: boolean`

              - `name: "edit"`

              - `permission_policy: BetaManagedAgentsAlwaysAllowPolicy or BetaManagedAgentsAlwaysAskPolicy or BetaManagedAgentsAutoPolicy`

                Permission policy for tool execution.

                - `BetaManagedAgentsAlwaysAllowPolicy object`

                  Tool calls are automatically approved without user confirmation.

                - `BetaManagedAgentsAlwaysAskPolicy object`

                  Tool calls require user confirmation before execution.

                - `BetaManagedAgentsAutoPolicy object`

                  The server decides each tool call individually. Based on the tool, its input, and the session content so far, it allows calls it judges safe and denies calls it judges high-risk. A call it cannot judge evaluates to ask or, for some causes (for example, when the organization is out of credits or has reached a spend limit), to deny.

            - `BetaManagedAgentsReadToolConfig object`

              Configuration for the read tool.

              - `type: "read"`

              - `enabled: boolean`

              - `name: "read"`

              - `permission_policy: BetaManagedAgentsAlwaysAllowPolicy or BetaManagedAgentsAlwaysAskPolicy or BetaManagedAgentsAutoPolicy`

                Permission policy for tool execution.

                - `BetaManagedAgentsAlwaysAllowPolicy object`

                  Tool calls are automatically approved without user confirmation.

                - `BetaManagedAgentsAlwaysAskPolicy object`

                  Tool calls require user confirmation before execution.

                - `BetaManagedAgentsAutoPolicy object`

                  The server decides each tool call individually. Based on the tool, its input, and the session content so far, it allows calls it judges safe and denies calls it judges high-risk. A call it cannot judge evaluates to ask or, for some causes (for example, when the organization is out of credits or has reached a spend limit), to deny.

            - `BetaManagedAgentsWriteToolConfig object`

              Configuration for the write tool.

              - `type: "write"`

              - `enabled: boolean`

              - `name: "write"`

              - `permission_policy: BetaManagedAgentsAlwaysAllowPolicy or BetaManagedAgentsAlwaysAskPolicy or BetaManagedAgentsAutoPolicy`

                Permission policy for tool execution.

                - `BetaManagedAgentsAlwaysAllowPolicy object`

                  Tool calls are automatically approved without user confirmation.

                - `BetaManagedAgentsAlwaysAskPolicy object`

                  Tool calls require user confirmation before execution.

                - `BetaManagedAgentsAutoPolicy object`

                  The server decides each tool call individually. Based on the tool, its input, and the session content so far, it allows calls it judges safe and denies calls it judges high-risk. A call it cannot judge evaluates to ask or, for some causes (for example, when the organization is out of credits or has reached a spend limit), to deny.

            - `BetaManagedAgentsGlobToolConfig object`

              Configuration for the glob tool.

              - `type: "glob"`

              - `enabled: boolean`

              - `name: "glob"`

              - `permission_policy: BetaManagedAgentsAlwaysAllowPolicy or BetaManagedAgentsAlwaysAskPolicy or BetaManagedAgentsAutoPolicy`

                Permission policy for tool execution.

                - `BetaManagedAgentsAlwaysAllowPolicy object`

                  Tool calls are automatically approved without user confirmation.

                - `BetaManagedAgentsAlwaysAskPolicy object`

                  Tool calls require user confirmation before execution.

                - `BetaManagedAgentsAutoPolicy object`

                  The server decides each tool call individually. Based on the tool, its input, and the session content so far, it allows calls it judges safe and denies calls it judges high-risk. A call it cannot judge evaluates to ask or, for some causes (for example, when the organization is out of credits or has reached a spend limit), to deny.

            - `BetaManagedAgentsGrepToolConfig object`

              Configuration for the grep tool.

              - `type: "grep"`

              - `enabled: boolean`

              - `name: "grep"`

              - `permission_policy: BetaManagedAgentsAlwaysAllowPolicy or BetaManagedAgentsAlwaysAskPolicy or BetaManagedAgentsAutoPolicy`

                Permission policy for tool execution.

                - `BetaManagedAgentsAlwaysAllowPolicy object`

                  Tool calls are automatically approved without user confirmation.

                - `BetaManagedAgentsAlwaysAskPolicy object`

                  Tool calls require user confirmation before execution.

                - `BetaManagedAgentsAutoPolicy object`

                  The server decides each tool call individually. Based on the tool, its input, and the session content so far, it allows calls it judges safe and denies calls it judges high-risk. A call it cannot judge evaluates to ask or, for some causes (for example, when the organization is out of credits or has reached a spend limit), to deny.

            - `BetaManagedAgentsWebFetchToolConfig object`

              Configuration for the `web_fetch` tool.

              - `type: "web_fetch"`

              - `enabled: boolean`

              - `name: "web_fetch"`

              - `permission_policy: BetaManagedAgentsAlwaysAllowPolicy or BetaManagedAgentsAlwaysAskPolicy or BetaManagedAgentsAutoPolicy`

                Permission policy for tool execution.

                - `BetaManagedAgentsAlwaysAllowPolicy object`

                  Tool calls are automatically approved without user confirmation.

                - `BetaManagedAgentsAlwaysAskPolicy object`

                  Tool calls require user confirmation before execution.

                - `BetaManagedAgentsAutoPolicy object`

                  The server decides each tool call individually. Based on the tool, its input, and the session content so far, it allows calls it judges safe and denies calls it judges high-risk. A call it cannot judge evaluates to ask or, for some causes (for example, when the organization is out of credits or has reached a spend limit), to deny.

              - `url_sources: BetaManagedAgentsWebFetchURLSources or null`

                Which sources contribute URLs the tool may fetch, always in the object form. Null when not set, which allows every source.

                - `client_tool_results: BetaManagedAgentsWebFetchURLSourceToolFilter or null`

                  Which custom tools' results contribute URLs that may be fetched. Null when not set, which allows every custom tool's results.

                  - `BetaManagedAgentsWebFetchURLSourceAll object`

                    Every URL from this source may be fetched. This is the default.

                    - `type: "all"`

                  - `BetaManagedAgentsWebFetchURLSourceNone object`

                    This source contributes no URLs that may be fetched.

                    - `type: "none"`

                  - `BetaManagedAgentsWebFetchURLSourceOnly object`

                    Only the named tools' results contribute URLs that may be fetched.

                    - `type: "only"`

                    - `tools: array of BetaManagedAgentsWebFetchURLSourceToolReference`

                      The tools whose results contribute. Between 1 and 128 entries, each with a unique name. An empty list is rejected; use `none` to exclude every tool's results.

                      - `type: "tool_reference"`

                        Must be "tool_reference".

                      - `name: string`

                        Name of the tool. Matching is exact and case-sensitive.

                        minLength: 1, maxLength: 128

                  - `BetaManagedAgentsWebFetchURLSourceExcept object`

                    Every tool's results contribute URLs that may be fetched, except the named tools' results.

                    - `type: "except"`

                    - `tools: array of BetaManagedAgentsWebFetchURLSourceToolReference`

                      The tools whose results do not contribute. Between 1 and 128 entries, each with a unique name. An empty list is rejected; use `all` to include every tool's results.

                      - `type: "tool_reference"`

                        Must be "tool_reference".

                      - `name: string`

                        Name of the tool. Matching is exact and case-sensitive.

                        minLength: 1, maxLength: 128

                - `server_tool_results: BetaManagedAgentsWebFetchURLSourceToolFilter or null`

                  Which of the `web_search` and `web_fetch` tools' results contribute URLs that may be fetched. Null when not set, which allows both.

                - `user_input: BetaManagedAgentsWebFetchURLSourceUserInput or null`

                  Whether URLs in the text of user messages may be fetched. Null when not set, which allows them.

                  - `BetaManagedAgentsWebFetchURLSourceAll object`

                    Every URL from this source may be fetched. This is the default.

                  - `BetaManagedAgentsWebFetchURLSourceNone object`

                    This source contributes no URLs that may be fetched.

              - `allowed_domains: optional array of string`

              - `blocked_domains: optional array of string`

              - `max_content_tokens: optional number or null`

                format: int32

            - `BetaManagedAgentsWebSearchToolConfig object`

              Configuration for the `web_search` tool.

              - `type: "web_search"`

              - `enabled: boolean`

              - `name: "web_search"`

              - `permission_policy: BetaManagedAgentsAlwaysAllowPolicy or BetaManagedAgentsAlwaysAskPolicy or BetaManagedAgentsAutoPolicy`

                Permission policy for tool execution.

                - `BetaManagedAgentsAlwaysAllowPolicy object`

                  Tool calls are automatically approved without user confirmation.

                - `BetaManagedAgentsAlwaysAskPolicy object`

                  Tool calls require user confirmation before execution.

                - `BetaManagedAgentsAutoPolicy object`

                  The server decides each tool call individually. Based on the tool, its input, and the session content so far, it allows calls it judges safe and denies calls it judges high-risk. A call it cannot judge evaluates to ask or, for some causes (for example, when the organization is out of credits or has reached a spend limit), to deny.

              - `allowed_domains: optional array of string`

              - `blocked_domains: optional array of string`

              - `user_location: optional BetaManagedAgentsUserLocation or null`

                Approximate user location for search result localization.

                - `type: "approximate"`

                  Location precision. Only "approximate" is supported.

                - `city: optional string or null`

                  City name.

                  minLength: 1, maxLength: 255

                - `country: optional string or null`

                  Two-letter ISO 3166-1 country code, uppercase.

                  pattern: `^[A-Z]{2}$`

                - `region: optional string or null`

                  Region or state name.

                  minLength: 1, maxLength: 255

                - `timezone: optional string or null`

                  IANA timezone identifier, e.g. "America/Los_Angeles".

                  minLength: 1, maxLength: 255

          - `default_config: BetaManagedAgentsAgentToolsetDefaultConfig`

            Resolved default configuration for agent tools.

            - `enabled: boolean`

            - `permission_policy: BetaManagedAgentsAlwaysAllowPolicy or BetaManagedAgentsAlwaysAskPolicy or BetaManagedAgentsAutoPolicy`

              Permission policy for tool execution.

              - `BetaManagedAgentsAlwaysAllowPolicy object`

                Tool calls are automatically approved without user confirmation.

              - `BetaManagedAgentsAlwaysAskPolicy object`

                Tool calls require user confirmation before execution.

              - `BetaManagedAgentsAutoPolicy object`

                The server decides each tool call individually. Based on the tool, its input, and the session content so far, it allows calls it judges safe and denies calls it judges high-risk. A call it cannot judge evaluates to ask or, for some causes (for example, when the organization is out of credits or has reached a spend limit), to deny.

        - `BetaManagedAgentsMCPToolset object`

          - `type: "mcp_toolset"`

          - `configs: array of BetaManagedAgentsMCPToolConfig`

            - `enabled: boolean`

            - `name: string`

            - `permission_policy: BetaManagedAgentsAlwaysAllowPolicy or BetaManagedAgentsAlwaysAskPolicy or BetaManagedAgentsAutoPolicy`

              Permission policy for tool execution.

              - `BetaManagedAgentsAlwaysAllowPolicy object`

                Tool calls are automatically approved without user confirmation.

              - `BetaManagedAgentsAlwaysAskPolicy object`

                Tool calls require user confirmation before execution.

              - `BetaManagedAgentsAutoPolicy object`

                The server decides each tool call individually. Based on the tool, its input, and the session content so far, it allows calls it judges safe and denies calls it judges high-risk. A call it cannot judge evaluates to ask or, for some causes (for example, when the organization is out of credits or has reached a spend limit), to deny.

          - `default_config: BetaManagedAgentsMCPToolsetDefaultConfig`

            Resolved default configuration for all tools from an MCP server.

            - `enabled: boolean`

            - `permission_policy: BetaManagedAgentsAlwaysAllowPolicy or BetaManagedAgentsAlwaysAskPolicy or BetaManagedAgentsAutoPolicy`

              Permission policy for tool execution.

              - `BetaManagedAgentsAlwaysAllowPolicy object`

                Tool calls are automatically approved without user confirmation.

              - `BetaManagedAgentsAlwaysAskPolicy object`

                Tool calls require user confirmation before execution.

              - `BetaManagedAgentsAutoPolicy object`

                The server decides each tool call individually. Based on the tool, its input, and the session content so far, it allows calls it judges safe and denies calls it judges high-risk. A call it cannot judge evaluates to ask or, for some causes (for example, when the organization is out of credits or has reached a spend limit), to deny.

          - `mcp_server_name: string`

        - `BetaManagedAgentsCustomTool object`

          A custom tool as returned in API responses.

          - `type: "custom"`

          - `description: string`

          - `input_schema: BetaManagedAgentsCustomToolInputSchema`

            JSON Schema for custom tool input parameters.

            - `type: "object"`

            - `properties: optional map[unknown] or null`

            - `required: optional array of string or null`

          - `name: string`

          - `permission_policy: optional BetaManagedAgentsAlwaysAllowPolicy or BetaManagedAgentsAlwaysAskPolicy or BetaManagedAgentsAutoPolicy`

            Permission policy for this tool. May be absent when none was set, which is equivalent to `always_allow`.

            - `BetaManagedAgentsAlwaysAllowPolicy object`

              Tool calls are automatically approved without user confirmation.

            - `BetaManagedAgentsAlwaysAskPolicy object`

              Tool calls require user confirmation before execution.

            - `BetaManagedAgentsAutoPolicy object`

              The server decides each tool call individually. Based on the tool, its input, and the session content so far, it allows calls it judges safe and denies calls it judges high-risk. A call it cannot judge evaluates to ask or, for some causes (for example, when the organization is out of credits or has reached a spend limit), to deny.

        - `BetaManagedAgentsMemoryToolset20261030 object`

          The memory toolset of an agent, with every default filled in.

          - `type: "memory_toolset_20261030"`

          - `configs: array of BetaManagedAgentsMemoryToolConfig`

            The memory tool configurations sent in the request, in the order they were sent. Empty if the request sent none.

            - `type: BetaManagedAgentsMemoryToolName`

              The same value as `name`.

              - `"memory_list"`

              - `"memory_read"`

              - `"memory_search"`

              - `"memory_write"`

              - `"memory_str_replace"`

              - `"memory_append"`

              - `"memory_delete"`

            - `enabled: boolean`

            - `name: BetaManagedAgentsMemoryToolName`

              Memory tool identifier. `memory_list`, `memory_read`, and `memory_search` are read operations; `memory_write`, `memory_str_replace`, `memory_append`, and `memory_delete` are write operations.

            - `permission_policy: BetaManagedAgentsAlwaysAllowPolicy or BetaManagedAgentsAlwaysAskPolicy or BetaManagedAgentsAutoPolicy`

              Permission policy for tool execution.

              - `BetaManagedAgentsAlwaysAllowPolicy object`

                Tool calls are automatically approved without user confirmation.

              - `BetaManagedAgentsAlwaysAskPolicy object`

                Tool calls require user confirmation before execution.

              - `BetaManagedAgentsAutoPolicy object`

                The server decides each tool call individually. Based on the tool, its input, and the session content so far, it allows calls it judges safe and denies calls it judges high-risk. A call it cannot judge evaluates to ask or, for some causes (for example, when the organization is out of credits or has reached a spend limit), to deny.

          - `default_config: BetaManagedAgentsAgentToolsetDefaultConfig`

            Resolved default configuration for agent tools.

      - `version: number`

        Version of the agent the snapshot was taken from.

        format: int32

  - `archived_at: string or null`

    When the thread was archived. Null if not archived.

    format: date-time

  - `created_at: string`

    When the thread was created.

    format: date-time

  - `parent_thread_id: string or null`

    Unique identifier of the thread that spawned this thread. Null for the primary thread.

    pattern: `^sthr_(local_)?01[1-9A-HJ-NP-Za-km-z]{22}$`

  - `session_id: string`

    Unique identifier of the session this thread belongs to.

  - `stats: BetaManagedAgentsSessionThreadStats or null`

    Timing statistics for this thread. Null until the thread first runs.

    - `active_seconds: optional number`

      Cumulative time in seconds the thread spent actively running. Excludes idle time.

      format: double

    - `duration_seconds: optional number`

      Elapsed time in seconds since thread creation. For archived threads, frozen at the final update.

      format: double

    - `startup_seconds: optional number`

      Time in seconds for the thread to begin running. Zero for child threads, which start immediately.

      format: double

  - `status: BetaManagedAgentsSessionThreadStatus`

    Current execution status of the thread.

    - `"running"`

    - `"idle"`

    - `"rescheduling"`

    - `"terminated"`

  - `updated_at: string`

    When the thread was last updated.

    format: date-time

  - `usage: BetaManagedAgentsSessionThreadUsage or null`

    Cumulative usage for this thread: tokens, active time, server tool requests, and list cost. Null until the thread first runs.

    - `active_seconds: optional number`

      Cumulative time in seconds this thread spent in `running` status. Equal to `stats.active_seconds`; repeated here so that a thread's usage carries every quantity its cost is priced on.

      format: double

    - `cache_creation: optional BetaManagedAgentsCacheCreationUsage`

      Tokens used to create prompt cache entries, broken down by cache TTL.

      - `ephemeral_1h_input_tokens: optional number`

        Tokens used to create 1-hour ephemeral cache entries.

        format: int64

      - `ephemeral_5m_input_tokens: optional number`

        Tokens used to create 5-minute ephemeral cache entries.

        format: int64

    - `cache_read_input_tokens: optional number`

      Total tokens read from the prompt cache.

      format: int64

    - `input_tokens: optional number`

      Total input tokens consumed across all turns.

      format: int64

    - `list_cost: optional BetaMonetaryAmount or null`

      Cumulative cost of this thread across all turns, priced at public list rates. Absent until cost tracking is available for the thread. Per-thread costs do not sum exactly to the session's aggregate `usage.list_cost`, because each figure is rounded to the nearest cent independently and the session figure also includes session runtime. The session figure is authoritative and is the one a budget is enforced against.

      - `amount: string`

        Amount in minor units of the currency, as an integer decimal string with no leading zeros: "2500" is $25.00 and "50" is fifty cents. The value is a string rather than a number so that no floating-point rounding is ever applied.

        maxLength: 19, pattern: ^(0|[1-9]\d*)$

      - `currency: BetaCurrency`

        Uppercase ISO 4217 currency code. Only `USD` is supported at present; the accepted set is closed and grows only when a new currency is priced.

    - `output_tokens: optional number`

      Total output tokens generated across all turns.

      format: int64

    - `server_tool_use: optional BetaManagedAgentsServerToolUsage or null`

      Cumulative server-executed tool usage across all turns of this thread. Absent until server-tool tracking is available for the thread.

      - `web_fetch_requests: optional number`

        Number of server-executed web fetch requests.

        format: int32

      - `web_search_requests: optional number`

        Number of server-executed web search requests.

        format: int32
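
The `list_cost.amount` string can be displayed without ever converting it to a number. The following is a minimal sketch, assuming `USD` (two minor-unit digits); `format_usd` is a hypothetical helper name, not part of the API.

```bash
# Hypothetical helper: render a minor-unit amount string as US dollars.
# Assumption: the currency is USD, so the last two digits are cents.
format_usd() {
  local amount="$1" dollars cents

  # Reject empty strings, non-digits, and leading zeros, matching ^(0|[1-9]\d*)$.
  case $amount in
    '' | *[!0-9]* | 0?*)
      echo "invalid amount: $amount" >&2
      return 1
      ;;
  esac

  # Enforce the documented maxLength of 19.
  if [ "${#amount}" -gt 19 ]; then
    echo "amount too long: $amount" >&2
    return 1
  fi

  # Left-pad with zeros so there is at least one dollar digit.
  while [ "${#amount}" -lt 3 ]; do
    amount="0$amount"
  done

  dollars=${amount%??}        # everything except the last two digits
  cents=${amount#"$dollars"}  # the last two digits
  printf '$%s.%s\n' "$dollars" "$cents"
}

format_usd 2500  # prints $25.00
format_usd 50    # prints $0.50
```

Slicing the string instead of dividing by 100 also avoids overflow: a 19-digit value can exceed the largest signed 64-bit integer.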

## Example

```bash
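# Signs the request with AWS Signature Version 4 (--aws-sigv4 requires curl 7.75.0 or later).
curl "https://bedrock.${AWS_REGION}.amazonaws.com/anthropic/v1/sessions/${SESSION_ID}/threads/${THREAD_ID}" \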
    -H 'anthropic-version: 2026-10-21' \
    -H 'anthropic-beta: managed-agents-2026-04-01' \
    --aws-sigv4 "aws:amz:$AWS_REGION:bedrock" \
    --user "$AWS_ACCESS_KEY_ID:$AWS_SECRET_ACCESS_KEY" \
    -H "x-amz-security-token: $AWS_SESSION_TOKEN"
```
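
One possible use of this request is to poll a thread until it stops running. The following is a minimal sketch, assuming `jq` is installed and that `idle` and `terminated` are the statuses worth stopping on. The helper names `get_thread` and `wait_for_thread`, the 5-second interval, and the 60-attempt limit are hypothetical choices, not part of the API.

```bash
# Hypothetical helper: fetch one thread and write the JSON body to stdout.
get_thread() {
  local session_id="$1" thread_id="$2"

  # Collect the curl options in the positional parameters.
  set -- --silent --show-error --fail \
    -H 'anthropic-version: 2026-10-21' \
    -H 'anthropic-beta: managed-agents-2026-04-01' \
    --aws-sigv4 "aws:amz:${AWS_REGION}:bedrock" \
    --user "${AWS_ACCESS_KEY_ID}:${AWS_SECRET_ACCESS_KEY}"

  # Only temporary AWS credentials come with a session token.
  if [ -n "${AWS_SESSION_TOKEN:-}" ]; then
    set -- "$@" -H "x-amz-security-token: ${AWS_SESSION_TOKEN}"
  fi

  curl "$@" "https://bedrock.${AWS_REGION}.amazonaws.com/anthropic/v1/sessions/${session_id}/threads/${thread_id}"
}

# Hypothetical helper: poll until the thread is idle or terminated, then print that status.
# Assumptions: jq is installed; the 5-second interval and 60-attempt limit are arbitrary.
wait_for_thread() {
  local attempt=0 thread_status

  while [ "$attempt" -lt 60 ]; do
    thread_status=$(get_thread "$1" "$2" | jq -r '.status')
    case $thread_status in
      idle | terminated)
        echo "$thread_status"
        return 0
        ;;
      running | rescheduling)
        sleep 5
        ;;
      *)
        # A failed request leaves the status empty and lands here.
        echo "unexpected status: '$thread_status'" >&2
        return 1
        ;;
    esac
    attempt=$((attempt + 1))
  done

  echo "gave up waiting for thread $2" >&2
  return 1
}
```

For example, `wait_for_thread "$SESSION_ID" "$THREAD_ID"` prints `idle` or `terminated` on success and returns a nonzero exit status on a failed request, an unrecognized status, or a timeout.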

### Response (200)

```json
{
  "id": "sthr_011CZkZVWa6oJjw1rgXZpnBt",
  "agent": {
    "id": "agent_011CZkYqphY8vELVzwCUpqiQ",
    "description": "A focused research subagent.",
    "mcp_servers": [],
    "model": {
      "id": "us.anthropic.claude-sonnet-5-5",
      "effort": {
        "type": "low"
      },
      "inference_geo": "inference_geo",
      "speed": "standard"
    },
    "name": "Researcher",
    "skills": [],
    "system": "You are a research subagent that gathers and summarises sources for the coordinating agent.",
    "tools": [
      {
        "configs": [],
        "default_config": {
          "enabled": true,
          "permission_policy": {
            "type": "always_ask"
          }
        },
        "type": "agent_toolset_20260401"
      }
    ],
    "type": "agent",
    "version": 1
  },
  "archived_at": null,
  "created_at": "2026-03-15T10:00:00Z",
  "parent_thread_id": null,
  "session_id": "sesn_011CZkZAtmR3yMPDzynEDxu7",
  "stats": {
    "active_seconds": 0,
    "duration_seconds": 0,
    "startup_seconds": 0
  },
  "status": "idle",
  "type": "session_thread",
  "updated_at": "2026-03-15T10:00:00Z",
  "usage": {
    "active_seconds": 0,
    "cache_creation": {
      "ephemeral_1h_input_tokens": 0,
      "ephemeral_5m_input_tokens": 0
    },
    "cache_read_input_tokens": 0,
    "input_tokens": 0,
    "list_cost": {
      "amount": "2500",
      "currency": "USD"
    },
    "output_tokens": 0,
    "server_tool_use": {
      "web_fetch_requests": 0,
      "web_search_requests": 3
    }
  }
}
```
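
Several response fields are nullable or optional, so a client should not assume they are always populated. The following is a minimal sketch of a null-safe summary, assuming `jq` is installed; `summarize_thread` and its output labels are hypothetical, not part of the API.

```bash
# Hypothetical helper: read a thread JSON body on stdin and print one tab-separated line.
# Assumption: jq is installed. The labels (primary, child, n/a, ...) are illustrative.
summarize_thread() {
  jq -r '
    [
      .id,
      .status,
      # parent_thread_id is null for the primary thread
      (if .parent_thread_id == null then "primary" else "child" end),
      # usage is null until the thread first runs; token counts are optional
      (if .usage == null then "not yet run"
       else "\(.usage.input_tokens // "n/a") in / \(.usage.output_tokens // "n/a") out"
       end),
      # list_cost may be absent or null; keep amount as a string of minor units
      (.usage.list_cost.amount // "cost unavailable")
    ] | @tsv'
}
```

With the response saved to a hypothetical file `thread.json`, run `summarize_thread < thread.json`. Missing token counts print as `n/a` rather than `0`, so an unreported value is not mistaken for zero usage.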