---
title: Get Session Thread
url: https://platform.claude.com/docs/en/api/beta/sessions/threads/retrieve
---

# Get Session Thread

See the [Amazon Bedrock version](/docs/en/api/http/beta/bedrock/sessions/threads/retrieve.md) of this page.

**GET** `/v1/sessions/{session_id}/threads/{thread_id}`

Retrieves a single thread of a session, identified by the session ID and the thread ID.

## Path parameters

- `session_id: string`

- `thread_id: string`
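Both parameters are substituted into the URL path. The following is a minimal sketch of filling in the path template. The helper name `thread_path` and the sample IDs are hypothetical, and percent-encoding each ID is a defensive choice rather than a requirement stated on this page.

```python
from urllib.parse import quote


def thread_path(session_id: str, thread_id: str) -> str:
    """Hypothetical helper: fill the path template for this endpoint."""
    if not session_id or not thread_id:
        raise ValueError("session_id and thread_id must both be non-empty")
    # safe="" also encodes "/", so an ID cannot add extra path segments.
    session = quote(session_id, safe="")
    thread = quote(thread_id, safe="")
    return f"/v1/sessions/{session}/threads/{thread}"


# Placeholder IDs, not real ID formats.
print(thread_path("example-session", "example-thread"))
# /v1/sessions/example-session/threads/example-thread
```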

## Headers

- `"anthropic-version": optional string`

  The version of the Claude API you want to use.

  Read more about [versioning and our version history](https://platform.claude.com/docs/en/api/versioning?sdk=http).

- `"anthropic-beta": optional array of AnthropicBeta`

  This endpoint is in beta: although the header is typed as optional, requests must include `managed-agents-2026-04-01` in it.

  - `string`

  - `"computer-use-2024-10-22"`

  - `"computer-use-2025-01-24"`

  - `"output-128k-2025-02-19"`

  - `"mcp-client-2025-04-04"`

  - `"mcp-client-2025-11-20"`

  - `"dev-full-thinking-2025-05-14"`

  - `"interleaved-thinking-2025-05-14"`

  - `"code-execution-2025-05-22"`

  - `"context-1m-2025-08-07"`

  - `"context-management-2025-06-27"`

  - `"model-context-window-exceeded-2025-08-26"`

  - `"fast-mode-2026-02-01"`

  - `"output-300k-2026-03-24"`

  - `"user-profiles-2026-03-24"`

  - `"user-profiles-2026-08-18"`

  - `"user-profiles-2026-09-04"`

  - `"advisor-tool-2026-03-01"`

  - `"managed-agents-2026-04-01"`

  - `"dreaming-2026-04-21"`

  - `"thinking-token-count-2026-05-13"`

  - `"server-side-fallback-2026-06-01"`

  - `"server-side-fallback-2026-07-01"`

  - `"fallback-credit-2026-06-01"`

  - `"fallback-credit-2026-07-01"`

  - `"agent-memory-2026-07-22"`

  - `"mid-conversation-tool-changes-2026-07-01"`

  - `"compact-2026-01-12"`

  - `"computer-use-2025-11-24"`

  - `"mcp-tunnels-2026-06-22"`

  - `"structured-outputs-2025-11-13"`

  - `"task-budgets-2026-03-13"`

  - `"thinking-display-updates-2026-08-18"`

  - `"mid-conversation-output-config-2026-07-01"`

  - `"thinking-binding-controls-2026-08-01"`

  - `"mid-conversation-system-clear-at-2026-08-21"`

  - `"compact-2026-09-04"`

  - `"inline-tools-2026-09-15"`

  - `"mcp-client-2026-09-15"`

  - `"ce-plugins-2026-09-01"`

  - `"spend-limit-reads-2026-09-26"`

  - `"telemetry-destinations-2026-08-11"`

  - `"webhooks-2026-10-07"`

  - `"admin-user-sign-out-2026-10-08"`

  - `"message-threads-2026-08-12"`

  - `"analytics-usage-cost-2026-08-24"`

  - `"experimental-claude-tag-2026-10-21"`

  - `"admin-ip-allowlist-2026-10-22"`

  - `"ce-claude-code-managed-settings-2026-10-06"`

  - `"ce-connectors-2026-09-16"`

  - `"ce-project-tags-2026-10-09"`

  - `"efs-2026-10-01"`

  - `"google-managed-data-controls-2026-09-01"`

  - `"mcp-client-2026-11-21"`

  - `"platform-efs-attestation-2026-11-05"`

  - `"resumption-2026-10-08"`

  - `"thinking-display-titles-2026-12-01"`

  - `"user-profiles-billing-2026-10-01"`

- `"anthropic-workspace-id": optional string`

  Optional header to select the Workspace for this request. The value is a Workspace ID (for example, `wrkspc_011CZkZaBF1tNoB5wlCeusgy`).

  Only needed for credentials that can act on more than one Workspace. A credential that belongs to a specific Workspace may omit it; if sent, it must match that Workspace.
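The headers above can be combined into a request as in this sketch, which uses only the Python standard library. It uses the base URL `https://api.anthropic.com`, authentication through an `Authorization: Bearer` header, and the version value `2026-10-21`, and it joins multiple beta names with commas. The helpers `build_request` and `fetch_thread` are hypothetical.

```python
import json
import urllib.request
from typing import Optional, Sequence
from urllib.parse import quote

BASE_URL = "https://api.anthropic.com"
API_VERSION = "2026-10-21"
REQUIRED_BETA = "managed-agents-2026-04-01"  # Required by this endpoint.


def build_request(
    api_key: str,
    session_id: str,
    thread_id: str,
    extra_betas: Sequence[str] = (),
    workspace_id: Optional[str] = None,
) -> urllib.request.Request:
    """Hypothetical helper: build (but do not send) the GET request."""
    session = quote(session_id, safe="")
    thread = quote(thread_id, safe="")
    url = f"{BASE_URL}/v1/sessions/{session}/threads/{thread}"

    # Always include the required beta first; dict.fromkeys drops duplicates.
    betas = list(dict.fromkeys([REQUIRED_BETA, *extra_betas]))
    headers = {
        "Authorization": f"Bearer {api_key}",
        "anthropic-version": API_VERSION,
        "anthropic-beta": ",".join(betas),  # Comma-separated.
    }
    # Only needed for credentials that can act on more than one Workspace.
    if workspace_id is not None:
        headers["anthropic-workspace-id"] = workspace_id
    return urllib.request.Request(url, headers=headers, method="GET")


def fetch_thread(request: urllib.request.Request) -> dict:
    """Hypothetical helper: send the request and decode the JSON body."""
    with urllib.request.urlopen(request, timeout=30) as response:
        return json.load(response)
```

Calling `fetch_thread(build_request(api_key, session_id, thread_id))` would return the thread object as a dictionary. Keeping construction separate from sending makes the headers easy to inspect without a network call.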

## Returns

- `BetaManagedAgentsSessionThread object`

  An execution thread within a `session`. Each session has one primary thread plus zero or more child threads.

  - `type: "session_thread"`

  - `id: string`

    Unique identifier for this thread.

  - `agent: BetaManagedAgentsSessionThreadAgent or BetaManagedAgentsAdvisor or BetaManagedAgentsInlineAgent`

    Resolved agent definition for this thread. Snapshot of the agent at thread creation time.

    - `BetaManagedAgentsSessionThreadAgent object`

      Resolved `agent` definition for a single `session_thread`. Snapshot of the agent at thread creation time. The multiagent roster is not repeated here; read it from `Session.agent`.

      - `type: "agent"`

      - `id: string`

      - `description: string or null`

      - `execution_identity: BetaManagedAgentsExecutionIdentity`

        Execution principal snapshotted from the agent at session creation. Always present; `{"type": "service_account"}` when runs carry no customer-named principal.

        - `BetaManagedAgentsAWSRoleExecutionIdentity object`

          An AWS IAM role principal as returned in API responses.

          - `type: "aws_role"`

          - `role_arn: string`

            The IAM role's ARN.

        - `BetaManagedAgentsServiceAccountExecutionIdentity object`

          The Anthropic-managed service account as returned in API responses.

          - `type: "service_account"`

      - `mcp_servers: array of BetaManagedAgentsMCPServerURLDefinition`

        - `type: "url"`

        - `name: string`

        - `url: string`

      - `model: BetaManagedAgentsModelConfig`

        Model identifier and configuration.

        - `id: BetaManagedAgentsModel`

          The model that powers the agent.

          See [models](https://docs.anthropic.com/en/docs/models-overview) for additional details and options.

          - `"claude-opus-5-6"`

            Powerful intelligence for coding, knowledge work, and long-running agents

          - `"claude-sonnet-5-6"`

            Efficient model for coding and agents

          - `"claude-fable-5-2"`

            Built for the most ambitious work in coding, enterprise workflows, and the sciences

          - `"claude-haiku-5-5"`

            Fastest model for high-volume, real-time tasks

          - `"claude-sonnet-5-5"`

            Efficient model for coding and agents

          - `"claude-opus-5-5"`

            Powerful intelligence for coding, knowledge work, and long-running agents

          - `"claude-fable-5-1"`

            Frontier intelligence for ambitious tasks across coding, scientific discovery, and enterprise workflows

          - `"claude-sonnet-5"`

            Efficient model for coding and agents

          - `"claude-fable-5"`

            Next generation of intelligence for the hardest knowledge work and coding problems

          - `"claude-opus-5"`

            Powerful intelligence for long-running agents and coding

          - `"claude-opus-4-8"`

            Powerful intelligence for long-running agents and coding

          - `"claude-opus-4-7"`

            Powerful intelligence for long-running agents and coding

          - `"claude-opus-4-6"`

            Powerful intelligence for long-running agents and coding

          - `"claude-sonnet-4-6"`

            Best combination of speed and intelligence

          - `"claude-haiku-4-5"`

          - `"claude-haiku-4-5-20251001"`

          - `"claude-opus-4-5"`

            **Deprecated**: Will reach end-of-life on January 22, 2027. Please migrate to `claude-opus-5-5`. See [model deprecations](https://docs.anthropic.com/en/docs/resources/model-deprecations) for more information.

            Powerful intelligence for long-running agents and coding

          - `"claude-opus-4-5-20251101"`

            **Deprecated**: Will reach end-of-life on January 22, 2027. Please migrate to `claude-opus-5-5`. See [model deprecations](https://docs.anthropic.com/en/docs/resources/model-deprecations) for more information.

            Powerful intelligence for long-running agents and coding

          - `string`

        - `effort: optional BetaManagedAgentsEffortLow or BetaManagedAgentsEffortMedium or BetaManagedAgentsEffortHigh or 2 more`

          How hard Claude works on each inference call. An object whose `type` is one of `low`, `medium`, `high`, `xhigh`, or `max`. Always present; when not supplied, it is resolved to the per-model default at save time.

          - `BetaManagedAgentsEffortLow object`

            Low effort. Favors latency over reasoning depth.

            - `type: "low"`

          - `BetaManagedAgentsEffortMedium object`

            Medium effort. Balances latency and reasoning depth.

            - `type: "medium"`

          - `BetaManagedAgentsEffortHigh object`

            High effort. Favors reasoning depth.

            - `type: "high"`

          - `BetaManagedAgentsEffortXHigh object`

            Extra-high effort. Not all models accept this level.

            - `type: "xhigh"`

          - `BetaManagedAgentsEffortMax object`

            Maximum effort. Favors reasoning depth over latency.

            - `type: "max"`

        - `inference_geo: optional string`

          Geographic region for model inference. When unset, requests fall back to the workspace's `default_inference_geo`.

        - `speed: optional "standard" or "fast"`

          Inference speed mode. `fast` provides significantly faster output token generation at premium pricing. Defaults to `standard`. Not all models support `fast`; invalid combinations are rejected at create time.

          - `"standard"`

          - `"fast"`

      - `name: string`

      - `skills: array of BetaManagedAgentsAnthropicSkill or BetaManagedAgentsCustomSkill`

        - `BetaManagedAgentsAnthropicSkill object`

          A resolved Anthropic-managed skill.

          - `type: "anthropic"`

          - `skill_id: string`

          - `version: string`

        - `BetaManagedAgentsCustomSkill object`

          A resolved user-created custom skill.

          - `type: "custom"`

          - `skill_id: string`

          - `version: string`

      - `system: string or null`

      - `tools: array of BetaManagedAgentsAgentToolset20260401 or BetaManagedAgentsMCPToolset or BetaManagedAgentsCustomTool`

        - `BetaManagedAgentsAgentToolset20260401 object`

          - `type: "agent_toolset_20260401"`

          - `configs: array of BetaManagedAgentsAgentToolConfig`

            - `BetaManagedAgentsBashToolConfig object`

              Configuration for the bash tool.

              - `type: "bash"`

              - `enabled: boolean`

              - `name: "bash"`

              - `permission_policy: BetaManagedAgentsAlwaysAllowPolicy or BetaManagedAgentsAlwaysAskPolicy or BetaManagedAgentsAutoPolicy`

                Permission policy for tool execution.

                - `BetaManagedAgentsAlwaysAllowPolicy object`

                  Tool calls are automatically approved without user confirmation.

                  - `type: "always_allow"`

                - `BetaManagedAgentsAlwaysAskPolicy object`

                  Tool calls require user confirmation before execution.

                  - `type: "always_ask"`

                - `BetaManagedAgentsAutoPolicy object`

                  The server evaluates each tool call individually. Based on the tool, its input, and the session content so far, it allows calls it judges safe and denies calls it judges high-risk. If the server cannot reach a judgment, the call evaluates to ask, or to deny for some causes, such as when the organization is out of credits or has reached a spend limit.

                  - `type: "auto"`

            - `BetaManagedAgentsEditToolConfig object`

              Configuration for the edit tool.

              - `type: "edit"`

              - `enabled: boolean`

              - `name: "edit"`

              - `permission_policy: BetaManagedAgentsAlwaysAllowPolicy or BetaManagedAgentsAlwaysAskPolicy or BetaManagedAgentsAutoPolicy`

                Permission policy for tool execution.

                - `BetaManagedAgentsAlwaysAllowPolicy object`

                  Tool calls are automatically approved without user confirmation.

                - `BetaManagedAgentsAlwaysAskPolicy object`

                  Tool calls require user confirmation before execution.

                - `BetaManagedAgentsAutoPolicy object`

                  The server evaluates each tool call individually. Based on the tool, its input, and the session content so far, it allows calls it judges safe and denies calls it judges high-risk. If the server cannot reach a judgment, the call evaluates to ask, or to deny for some causes, such as when the organization is out of credits or has reached a spend limit.

            - `BetaManagedAgentsReadToolConfig object`

              Configuration for the read tool.

              - `type: "read"`

              - `enabled: boolean`

              - `name: "read"`

              - `permission_policy: BetaManagedAgentsAlwaysAllowPolicy or BetaManagedAgentsAlwaysAskPolicy or BetaManagedAgentsAutoPolicy`

                Permission policy for tool execution.

                - `BetaManagedAgentsAlwaysAllowPolicy object`

                  Tool calls are automatically approved without user confirmation.

                - `BetaManagedAgentsAlwaysAskPolicy object`

                  Tool calls require user confirmation before execution.

                - `BetaManagedAgentsAutoPolicy object`

                  The server evaluates each tool call individually. Based on the tool, its input, and the session content so far, it allows calls it judges safe and denies calls it judges high-risk. If the server cannot reach a judgment, the call evaluates to ask, or to deny for some causes, such as when the organization is out of credits or has reached a spend limit.

            - `BetaManagedAgentsWriteToolConfig object`

              Configuration for the write tool.

              - `type: "write"`

              - `enabled: boolean`

              - `name: "write"`

              - `permission_policy: BetaManagedAgentsAlwaysAllowPolicy or BetaManagedAgentsAlwaysAskPolicy or BetaManagedAgentsAutoPolicy`

                Permission policy for tool execution.

                - `BetaManagedAgentsAlwaysAllowPolicy object`

                  Tool calls are automatically approved without user confirmation.

                - `BetaManagedAgentsAlwaysAskPolicy object`

                  Tool calls require user confirmation before execution.

                - `BetaManagedAgentsAutoPolicy object`

                  The server evaluates each tool call individually. Based on the tool, its input, and the session content so far, it allows calls it judges safe and denies calls it judges high-risk. If the server cannot reach a judgment, the call evaluates to ask, or to deny for some causes, such as when the organization is out of credits or has reached a spend limit.

            - `BetaManagedAgentsGlobToolConfig object`

              Configuration for the glob tool.

              - `type: "glob"`

              - `enabled: boolean`

              - `name: "glob"`

              - `permission_policy: BetaManagedAgentsAlwaysAllowPolicy or BetaManagedAgentsAlwaysAskPolicy or BetaManagedAgentsAutoPolicy`

                Permission policy for tool execution.

                - `BetaManagedAgentsAlwaysAllowPolicy object`

                  Tool calls are automatically approved without user confirmation.

                - `BetaManagedAgentsAlwaysAskPolicy object`

                  Tool calls require user confirmation before execution.

                - `BetaManagedAgentsAutoPolicy object`

                  The server evaluates each tool call individually. Based on the tool, its input, and the session content so far, it allows calls it judges safe and denies calls it judges high-risk. If the server cannot reach a judgment, the call evaluates to ask, or to deny for some causes, such as when the organization is out of credits or has reached a spend limit.

            - `BetaManagedAgentsGrepToolConfig object`

              Configuration for the grep tool.

              - `type: "grep"`

              - `enabled: boolean`

              - `name: "grep"`

              - `permission_policy: BetaManagedAgentsAlwaysAllowPolicy or BetaManagedAgentsAlwaysAskPolicy or BetaManagedAgentsAutoPolicy`

                Permission policy for tool execution.

                - `BetaManagedAgentsAlwaysAllowPolicy object`

                  Tool calls are automatically approved without user confirmation.

                - `BetaManagedAgentsAlwaysAskPolicy object`

                  Tool calls require user confirmation before execution.

                - `BetaManagedAgentsAutoPolicy object`

                  The server evaluates each tool call individually. Based on the tool, its input, and the session content so far, it allows calls it judges safe and denies calls it judges high-risk. If the server cannot reach a judgment, the call evaluates to ask, or to deny for some causes, such as when the organization is out of credits or has reached a spend limit.

            - `BetaManagedAgentsWebFetchToolConfig object`

              Configuration for the `web_fetch` tool.

              - `type: "web_fetch"`

              - `enabled: boolean`

              - `name: "web_fetch"`

              - `permission_policy: BetaManagedAgentsAlwaysAllowPolicy or BetaManagedAgentsAlwaysAskPolicy or BetaManagedAgentsAutoPolicy`

                Permission policy for tool execution.

                - `BetaManagedAgentsAlwaysAllowPolicy object`

                  Tool calls are automatically approved without user confirmation.

                - `BetaManagedAgentsAlwaysAskPolicy object`

                  Tool calls require user confirmation before execution.

                - `BetaManagedAgentsAutoPolicy object`

                  The server evaluates each tool call individually. Based on the tool, its input, and the session content so far, it allows calls it judges safe and denies calls it judges high-risk. If the server cannot reach a judgment, the call evaluates to ask, or to deny for some causes, such as when the organization is out of credits or has reached a spend limit.

              - `url_sources: BetaManagedAgentsWebFetchURLSources or null`

                Which sources contribute URLs the tool may fetch, always in the object form. Null when not set, which allows every source.

                - `client_tool_results: BetaManagedAgentsWebFetchURLSourceToolFilter or null`

                  Which custom tools' results contribute URLs that may be fetched. Null when not set, which allows every custom tool's results.

                  - `BetaManagedAgentsWebFetchURLSourceAll object`

                    Every URL from this source may be fetched. This is the default.

                    - `type: "all"`

                  - `BetaManagedAgentsWebFetchURLSourceNone object`

                    This source contributes no URLs that may be fetched.

                    - `type: "none"`

                  - `BetaManagedAgentsWebFetchURLSourceOnly object`

                    Only the named tools' results contribute URLs that may be fetched.

                    - `type: "only"`

                    - `tools: array of BetaManagedAgentsWebFetchURLSourceToolReference`

                      The tools whose results contribute. Between 1 and 128 entries, each with a unique name. An empty list is rejected; use the `none` type to allow no tool's results.

                      - `type: "tool_reference"`

                        Must be `"tool_reference"`.

                      - `name: string`

                        Name of the tool. Matching is exact and case-sensitive.

                        minLength: 1, maxLength: 128

                  - `BetaManagedAgentsWebFetchURLSourceExcept object`

                    The results of every tool except the named ones contribute URLs that may be fetched.

                    - `type: "except"`

                    - `tools: array of BetaManagedAgentsWebFetchURLSourceToolReference`

                      The tools whose results do not contribute. Between 1 and 128 entries, each with a unique name. An empty list is rejected; use the `all` type to exclude no tool's results.

                      - `type: "tool_reference"`

                        Must be `"tool_reference"`.

                      - `name: string`

                        Name of the tool. Matching is exact and case-sensitive.

                        minLength: 1, maxLength: 128

                - `server_tool_results: BetaManagedAgentsWebFetchURLSourceToolFilter or null`

                  Which of the `web_search` and `web_fetch` tools' results contribute URLs that may be fetched. Null when not set, which allows both.

                - `user_input: BetaManagedAgentsWebFetchURLSourceUserInput or null`

                  Whether URLs in the text of user messages may be fetched. Null when not set, which allows them.

                  - `BetaManagedAgentsWebFetchURLSourceAll object`

                    Every URL from this source may be fetched. This is the default.

                  - `BetaManagedAgentsWebFetchURLSourceNone object`

                    This source contributes no URLs that may be fetched.

              - `allowed_domains: optional array of string`

              - `blocked_domains: optional array of string`

              - `max_content_tokens: optional number or null`

                format: int32

            - `BetaManagedAgentsWebSearchToolConfig object`

              Configuration for the `web_search` tool.

              - `type: "web_search"`

              - `enabled: boolean`

              - `name: "web_search"`

              - `permission_policy: BetaManagedAgentsAlwaysAllowPolicy or BetaManagedAgentsAlwaysAskPolicy or BetaManagedAgentsAutoPolicy`

                Permission policy for tool execution.

                - `BetaManagedAgentsAlwaysAllowPolicy object`

                  Tool calls are automatically approved without user confirmation.

                - `BetaManagedAgentsAlwaysAskPolicy object`

                  Tool calls require user confirmation before execution.

                - `BetaManagedAgentsAutoPolicy object`

                  The server evaluates each tool call individually. Based on the tool, its input, and the session content so far, it allows calls it judges safe and denies calls it judges high-risk. If the server cannot reach a judgment, the call evaluates to ask, or to deny for some causes, such as when the organization is out of credits or has reached a spend limit.

              - `allowed_domains: optional array of string`

              - `blocked_domains: optional array of string`

              - `user_location: optional BetaManagedAgentsUserLocation or null`

                Approximate user location for search result localization.

                - `type: "approximate"`

                  Location precision. Only "approximate" is supported.

                - `city: optional string or null`

                  City name.

                  minLength: 1, maxLength: 255

                - `country: optional string or null`

                  Two-letter ISO 3166-1 country code, uppercase.

                  pattern: `^[A-Z]{2}$`

                - `region: optional string or null`

                  Region or state name.

                  minLength: 1, maxLength: 255

                - `timezone: optional string or null`

                  IANA timezone identifier, e.g. "America/Los_Angeles".

                  minLength: 1, maxLength: 255

          - `default_config: BetaManagedAgentsAgentToolsetDefaultConfig`

            Resolved default configuration for agent tools.

            - `enabled: boolean`

            - `permission_policy: BetaManagedAgentsAlwaysAllowPolicy or BetaManagedAgentsAlwaysAskPolicy or BetaManagedAgentsAutoPolicy`

              Permission policy for tool execution.

              - `BetaManagedAgentsAlwaysAllowPolicy object`

                Tool calls are automatically approved without user confirmation.

              - `BetaManagedAgentsAlwaysAskPolicy object`

                Tool calls require user confirmation before execution.

              - `BetaManagedAgentsAutoPolicy object`

                The server evaluates each tool call individually. Based on the tool, its input, and the session content so far, it allows calls it judges safe and denies calls it judges high-risk. If the server cannot reach a judgment, the call evaluates to ask, or to deny for some causes, such as when the organization is out of credits or has reached a spend limit.

        - `BetaManagedAgentsMCPToolset object`

          - `type: "mcp_toolset"`

          - `configs: array of BetaManagedAgentsMCPToolConfig`

            - `enabled: boolean`

            - `name: string`

            - `permission_policy: BetaManagedAgentsAlwaysAllowPolicy or BetaManagedAgentsAlwaysAskPolicy or BetaManagedAgentsAutoPolicy`

              Permission policy for tool execution.

              - `BetaManagedAgentsAlwaysAllowPolicy object`

                Tool calls are automatically approved without user confirmation.

              - `BetaManagedAgentsAlwaysAskPolicy object`

                Tool calls require user confirmation before execution.

              - `BetaManagedAgentsAutoPolicy object`

                The server evaluates each tool call individually. Based on the tool, its input, and the session content so far, it allows calls it judges safe and denies calls it judges high-risk. If the server cannot reach a judgment, the call evaluates to ask, or to deny for some causes, such as when the organization is out of credits or has reached a spend limit.

          - `default_config: BetaManagedAgentsMCPToolsetDefaultConfig`

            Resolved default configuration for all tools from an MCP server.

            - `enabled: boolean`

            - `permission_policy: BetaManagedAgentsAlwaysAllowPolicy or BetaManagedAgentsAlwaysAskPolicy or BetaManagedAgentsAutoPolicy`

              Permission policy for tool execution.

              - `BetaManagedAgentsAlwaysAllowPolicy object`

                Tool calls are automatically approved without user confirmation.

              - `BetaManagedAgentsAlwaysAskPolicy object`

                Tool calls require user confirmation before execution.

              - `BetaManagedAgentsAutoPolicy object`

                The server evaluates each tool call individually. Based on the tool, its input, and the session content so far, it allows calls it judges safe and denies calls it judges high-risk. If the server cannot reach a judgment, the call evaluates to ask, or to deny for some causes, such as when the organization is out of credits or has reached a spend limit.

          - `mcp_server_name: string`

        - `BetaManagedAgentsCustomTool object`

          A custom tool as returned in API responses.

          - `type: "custom"`

          - `description: string`

          - `input_schema: BetaManagedAgentsCustomToolInputSchema`

            JSON Schema for custom tool input parameters.

            - `type: "object"`

            - `properties: optional map[unknown] or null`

            - `required: optional array of string or null`

          - `name: string`

          - `permission_policy: optional BetaManagedAgentsAlwaysAllowPolicy or BetaManagedAgentsAlwaysAskPolicy or BetaManagedAgentsAutoPolicy`

            Permission policy for this tool. May be absent if none was set, in which case the policy is `always_allow`.

            - `BetaManagedAgentsAlwaysAllowPolicy object`

              Tool calls are automatically approved without user confirmation.

            - `BetaManagedAgentsAlwaysAskPolicy object`

              Tool calls require user confirmation before execution.

            - `BetaManagedAgentsAutoPolicy object`

              The server evaluates each tool call individually. Based on the tool, its input, and the session content so far, it allows calls it judges safe and denies calls it judges high-risk. If the server cannot reach a judgment, the call evaluates to ask, or to deny for some causes, such as when the organization is out of credits or has reached a spend limit.

      - `version: number`

        format: int32

    - `BetaManagedAgentsAdvisor object`

      Platform advisor roster entry: a model the session's primary thread may consult mid-turn.

      - `type: "advisor"`

      - `model: string`

        The advisor model ID.

    - `BetaManagedAgentsInlineAgent object`

      An agent that has no Agent resource, and so no `id` or `version`. It is defined inline, in a workflow run's plan or when a session thread is spawned, and is not saved.

      - `type: "inline"`

      - `description: string or null`

      - `execution_identity: BetaManagedAgentsExecutionIdentity`

        The session's execution principal.

      - `mcp_servers: array of BetaManagedAgentsMCPServerURLDefinition`

        - `type: "url"`

        - `name: string`

        - `url: string`

      - `model: BetaManagedAgentsModelConfig`

        Model identifier and configuration.

      - `name: string`

        The name given in the agent's definition, or one assigned by the server.

      - `skills: array of BetaManagedAgentsAnthropicSkill or BetaManagedAgentsCustomSkill`

        - `BetaManagedAgentsAnthropicSkill object`

          A resolved Anthropic-managed skill.

        - `BetaManagedAgentsCustomSkill object`

          A resolved user-created custom skill.

      - `system: string or null`

      - `tools: array of BetaManagedAgentsAgentToolset20260401 or BetaManagedAgentsMCPToolset or BetaManagedAgentsCustomTool`

        - `BetaManagedAgentsAgentToolset20260401 object`

        - `BetaManagedAgentsMCPToolset object`

        - `BetaManagedAgentsCustomTool object`

          A custom tool as returned in API responses.

  - `archived_at: string or null`

    When the thread was archived. Null if not archived.

    format: date-time

  - `created_at: string`

    When the thread was created.

    format: date-time

  - `parent_thread_id: string or null`

    ID of the parent thread that spawned this thread. Null for the primary thread.

  - `session_id: string`

    ID of the session this thread belongs to.

  - `stats: BetaManagedAgentsSessionThreadStats or null`

    Timing statistics for this thread. Null until the thread's first status transition.

    - `active_seconds: optional number`

      Cumulative time in seconds the thread spent actively running. Excludes idle time.

      format: double

    - `duration_seconds: optional number`

      Elapsed time since thread creation in seconds. For archived threads, frozen at the final update.

      format: double

    - `startup_seconds: optional number`

      Time in seconds for the thread to begin running. Zero for child threads, which start immediately.

      format: double

  - `status: BetaManagedAgentsSessionThreadStatus`

    Current execution status of the thread.

    - `"running"`

    - `"idle"`

    - `"rescheduling"`

    - `"terminated"`

  - `updated_at: string`

    When the thread was last updated.

    format: date-time

  - `usage: BetaManagedAgentsSessionThreadUsage or null`

    Cumulative token usage for this thread. Null until the thread's first idle transition.

    - `active_seconds: optional number`

      Cumulative time in seconds this thread spent in running status. Equal to `stats.active_seconds`; surfaced here so a thread's usage carries every quantity its cost is priced on.

      format: double

    - `cache_creation: optional BetaManagedAgentsCacheCreationUsage`

      Tokens used to create prompt cache entries, broken down by cache TTL.

      - `ephemeral_1h_input_tokens: optional number`

        Tokens used to create 1-hour ephemeral cache entries.

        format: int64

      - `ephemeral_5m_input_tokens: optional number`

        Tokens used to create 5-minute ephemeral cache entries.

        format: int64

    - `cache_read_input_tokens: optional number`

      Total tokens read from the prompt cache.

      format: int64

    - `input_tokens: optional number`

      Total input tokens consumed across all turns.

      format: int64

    - `list_cost: optional BetaMonetaryAmount or null`

      Cumulative cost of this thread across all turns, priced at public list rates. Absent until cost tracking is available for the thread. Per-thread costs do not sum exactly to the session's aggregate `usage.list_cost`, because each figure is rounded to the nearest cent independently and the session figure also includes session runtime. The session figure is authoritative and is the one a budget is enforced against.

      - `amount: string`

        Amount in minor units of the currency, as an integer decimal string with no leading zeros: `"2500"` is $25.00 and `"50"` is fifty cents. The value is a string rather than a number so that no floating-point rounding is ever applied.

        maxLength: 19, pattern: ^(0|[1-9]\d*)$

      - `currency: BetaCurrency`

        Uppercase ISO 4217 currency code. `USD` is currently the only supported currency; the accepted set is closed and grows only when a new currency is priced.

    - `output_tokens: optional number`

      Total output tokens generated across all turns.

      format: int64

    - `server_tool_use: optional BetaManagedAgentsServerToolUsage or null`

      Cumulative server-executed tool usage across all turns of this thread. Absent until server-tool tracking is available for the thread.

      - `web_fetch_requests: optional number`

        Number of server-executed web fetch requests.

        format: int32

      - `web_search_requests: optional number`

        Number of server-executed web search requests.

        format: int32

  - `workflow_run_id: string or null`

    ID of the workflow run that created this thread. Null for threads not created by a workflow run.
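
Because `usage.list_cost.amount` is a string of minor units, one way to display it without rounding is to treat it as text. This is a minimal sketch, assuming `USD` with two minor-unit digits; `format_usd` is a hypothetical helper, not part of the API.

```bash
# Hypothetical helper: format a minor-unit amount string as US dollars.
# Assumes two minor-unit digits (cents).
format_usd() {
  local amount="$1" dollars

  # Reject empty input, non-digits, and leading zeros, matching ^(0|[1-9]\d*)$.
  case $amount in
    '' | *[!0-9]* | 0?*) return 1 ;;
  esac
  # Enforce maxLength: 19.
  [ "${#amount}" -le 19 ] || return 1

  # Left-pad with zeros so there is at least one digit before the decimal point.
  while [ "${#amount}" -lt 3 ]; do
    amount="0$amount"
  done

  # Split off the last two characters as cents.
  dollars=${amount%??}
  printf '$%s.%s\n' "$dollars" "${amount#"$dollars"}"
}

format_usd 2500  # prints $25.00
format_usd 50    # prints $0.50
```

String slicing also avoids overflow: a 19-digit amount can exceed the signed 64-bit range that Bash arithmetic uses.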

## Example

```bash
curl "https://api.anthropic.com/v1/sessions/$SESSION_ID/threads/$THREAD_ID" \
    -H 'anthropic-version: 2026-10-21' \
    -H 'anthropic-beta: managed-agents-2026-04-01' \
    -H "Authorization: Bearer $ANTHROPIC_API_KEY"
```

### Response (200)

```json
{
  "id": "sthr_011CZkZVWa6oJjw1rgXZpnBt",
  "agent": {
    "id": "agent_011CZkYqphY8vELVzwCUpqiQ",
    "description": "A focused research subagent.",
    "execution_identity": {
      "type": "service_account"
    },
    "mcp_servers": [],
    "model": {
      "id": "claude-opus-5-5",
      "effort": {
        "type": "low"
      },
      "inference_geo": "inference_geo",
      "speed": "standard"
    },
    "name": "Researcher",
    "skills": [],
    "system": "You are a research subagent that gathers and summarises sources for the coordinating agent.",
    "tools": [
      {
        "configs": [],
        "default_config": {
          "enabled": true,
          "permission_policy": {
            "type": "always_ask"
          }
        },
        "type": "agent_toolset_20260401"
      }
    ],
    "type": "agent",
    "version": 1
  },
  "archived_at": null,
  "created_at": "2026-03-15T10:00:00Z",
  "parent_thread_id": null,
  "session_id": "sesn_011CZkZAtmR3yMPDzynEDxu7",
  "stats": {
    "active_seconds": 0,
    "duration_seconds": 0,
    "startup_seconds": 0
  },
  "status": "idle",
  "type": "session_thread",
  "updated_at": "2026-03-15T10:00:00Z",
  "usage": {
    "active_seconds": 0,
    "cache_creation": {
      "ephemeral_1h_input_tokens": 0,
      "ephemeral_5m_input_tokens": 0
    },
    "cache_read_input_tokens": 0,
    "input_tokens": 0,
    "list_cost": {
      "amount": "2500",
      "currency": "USD"
    },
    "output_tokens": 0,
    "server_tool_use": {
      "web_fetch_requests": 0,
      "web_search_requests": 3
    }
  },
  "workflow_run_id": null
}
```
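
The `status` field in this response can drive a simple polling loop. This is a minimal sketch that assumes `jq` is installed and stops when the status is `idle` or `terminated`; `thread_status`, `wait_for_thread`, and the default attempt count and delay are hypothetical.

```bash
# Hypothetical helper: print the current status of a thread (assumes jq is installed).
thread_status() {
  local body
  body=$(curl -sSf "https://api.anthropic.com/v1/sessions/$1/threads/$2" \
      -H 'anthropic-version: 2026-10-21' \
      -H 'anthropic-beta: managed-agents-2026-04-01' \
      -H "Authorization: Bearer $ANTHROPIC_API_KEY") || return 1
  printf '%s' "$body" | jq -er '.status'
}

# Hypothetical helper: poll until the thread is idle or terminated.
# Usage: wait_for_thread SESSION_ID THREAD_ID [ATTEMPTS] [DELAY_SECONDS]
# Returns 0 and prints the final status, 1 on error, 2 on timeout.
wait_for_thread() {
  local attempts="${3:-60}" delay="${4:-5}" state
  while [ "$attempts" -gt 0 ]; do
    state=$(thread_status "$1" "$2") || return 1
    case $state in
      # A thread that waits on requires_action also counts as idle.
      idle | terminated) printf '%s\n' "$state"; return 0 ;;
      running | rescheduling) sleep "$delay" ;;
      *) echo "unexpected status: $state" >&2; return 1 ;;
    esac
    attempts=$((attempts - 1))
  done
  return 2
}
```

For example, `wait_for_thread "$SESSION_ID" "$THREAD_ID" 30 2` checks up to 30 times, two seconds apart.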

## Example (Claude Platform on AWS)

```bash
curl "https://aws-external-anthropic.$AWS_REGION.api.aws/v1/sessions/$SESSION_ID/threads/$THREAD_ID" \
    -H 'anthropic-version: 2026-10-21' \
    -H 'anthropic-beta: managed-agents-2026-04-01' \
    --aws-sigv4 "aws:amz:$AWS_REGION:aws-external-anthropic" \
    --user "$AWS_ACCESS_KEY_ID:$AWS_SECRET_ACCESS_KEY" \
    -H "x-amz-security-token: $AWS_SESSION_TOKEN" \
    -H "anthropic-workspace-id: $ANTHROPIC_AWS_WORKSPACE_ID"
```

## Example (Google Cloud, Anthropic managed)

```bash
curl "https://claude.googleapis.com/v1/projects/$ANTHROPIC_GOOGLE_CLOUD_PROJECT/locations/global/workspaces/$ANTHROPIC_GOOGLE_CLOUD_WORKSPACE_ID/invoke/v1/sessions/$SESSION_ID/threads/$THREAD_ID" \
    -H 'anthropic-version: 2026-10-21' \
    -H 'anthropic-beta: managed-agents-2026-04-01' \
    -H "Authorization: Bearer $(gcloud auth application-default print-access-token)"
```
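
The three platform examples share the same `/v1/sessions/{session_id}/threads/{thread_id}` path and differ in base URL and authentication. A script that targets more than one platform could build the URL in one place, as in this sketch; `thread_url` and the labels `anthropic`, `aws`, and `gcp` are hypothetical names.

```bash
# Hypothetical helper. Usage: thread_url PLATFORM SESSION_ID THREAD_ID
# PLATFORM is one of the illustrative labels: anthropic, aws, gcp.
thread_url() {
  local suffix="v1/sessions/$2/threads/$3"
  case $1 in
    anthropic)
      printf 'https://api.anthropic.com/%s\n' "$suffix" ;;
    aws)
      # ${VAR:?} aborts with an error if the variable is unset or empty.
      printf 'https://aws-external-anthropic.%s.api.aws/%s\n' "${AWS_REGION:?}" "$suffix" ;;
    gcp)
      printf 'https://claude.googleapis.com/v1/projects/%s/locations/global/workspaces/%s/invoke/%s\n' \
          "${ANTHROPIC_GOOGLE_CLOUD_PROJECT:?}" "${ANTHROPIC_GOOGLE_CLOUD_WORKSPACE_ID:?}" "$suffix" ;;
    *)
      echo "unknown platform: $1" >&2
      return 1 ;;
  esac
}
```

The helper covers only the URL; each platform still needs the authentication options shown in its own example.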