---
title: Get Skill
url: https://platform.claude.com/docs/en/api/beta/skills/retrieve
---

# Get Skill

**GET** `/v1/skills/{skill_id}`

Retrieves a single Skill by its ID.

## Path parameters

- `skill_id: string`

  Unique identifier of the Skill to retrieve.

  The format and length of IDs may change over time.
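
Because the ID format may change, it is safer to treat `skill_id` as an opaque string than to check it for a prefix or a fixed length. The following is a minimal sketch that builds the request URL without making assumptions about the ID, percent-encoding any byte outside the RFC 3986 unreserved set. The `urlencode` and `skill_url` helpers are hypothetical and not part of the API.

```bash
# Hypothetical helper: percent-encode every byte outside the RFC 3986 unreserved set.
urlencode() {
  local LC_ALL=C   # iterate over bytes rather than multibyte characters
  local s="$1" i c n
  for ((i = 0; i < ${#s}; i++)); do
    c="${s:i:1}"
    case "$c" in
      [A-Za-z0-9._~-]) printf '%s' "$c" ;;   # unreserved: emit unchanged
      *)
        printf -v n '%d' "'$c"               # numeric value of the byte
        printf '%%%02X' $((n & 0xFF))
        ;;
    esac
  done
}

# Hypothetical helper: build the endpoint URL without validating the ID's shape.
skill_url() {
  printf 'https://api.anthropic.com/v1/skills/%s\n' "$(urlencode "$1")"
}

skill_url "skill_01JAbcdefghijklmnopqrstuvw"
# prints https://api.anthropic.com/v1/skills/skill_01JAbcdefghijklmnopqrstuvw
```

An ID made only of letters, digits, and underscores passes through unchanged, so the encoding only takes effect if a future format includes reserved characters.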

## Headers

- `"anthropic-version": optional string`

  The version of the Claude API you want to use.

  For details and the version history, see [API versioning](https://platform.claude.com/docs/en/api/versioning?sdk=http).

- `"anthropic-beta": optional array of AnthropicBeta`

  Optional header that specifies one or more beta versions to use.

  - `string`

  - `"computer-use-2024-10-22"`

  - `"computer-use-2025-01-24"`

  - `"output-128k-2025-02-19"`

  - `"mcp-client-2025-04-04"`

  - `"mcp-client-2025-11-20"`

  - `"dev-full-thinking-2025-05-14"`

  - `"interleaved-thinking-2025-05-14"`

  - `"code-execution-2025-05-22"`

  - `"context-1m-2025-08-07"`

  - `"context-management-2025-06-27"`

  - `"model-context-window-exceeded-2025-08-26"`

  - `"fast-mode-2026-02-01"`

  - `"output-300k-2026-03-24"`

  - `"user-profiles-2026-03-24"`

  - `"user-profiles-2026-08-18"`

  - `"user-profiles-2026-09-04"`

  - `"advisor-tool-2026-03-01"`

  - `"managed-agents-2026-04-01"`

  - `"dreaming-2026-04-21"`

  - `"thinking-token-count-2026-05-13"`

  - `"server-side-fallback-2026-06-01"`

  - `"server-side-fallback-2026-07-01"`

  - `"fallback-credit-2026-06-01"`

  - `"fallback-credit-2026-07-01"`

  - `"agent-memory-2026-07-22"`

  - `"mid-conversation-tool-changes-2026-07-01"`

  - `"compact-2026-01-12"`

  - `"computer-use-2025-11-24"`

  - `"mcp-tunnels-2026-06-22"`

  - `"structured-outputs-2025-11-13"`

  - `"task-budgets-2026-03-13"`

  - `"thinking-display-updates-2026-08-18"`

  - `"mid-conversation-output-config-2026-07-01"`

  - `"thinking-binding-controls-2026-08-01"`

  - `"mid-conversation-system-clear-at-2026-08-21"`

  - `"compact-2026-09-04"`

  - `"inline-tools-2026-09-15"`

  - `"mcp-client-2026-09-15"`

  - `"ce-plugins-2026-09-01"`

  - `"spend-limit-reads-2026-09-26"`

  - `"telemetry-destinations-2026-08-11"`

  - `"webhooks-2026-10-07"`

  - `"admin-user-sign-out-2026-10-08"`

  - `"message-threads-2026-08-12"`

  - `"analytics-usage-cost-2026-08-24"`

  - `"experimental-claude-tag-2026-10-21"`

  - `"admin-ip-allowlist-2026-10-22"`

  - `"ce-claude-code-managed-settings-2026-10-06"`

  - `"ce-connectors-2026-09-16"`

  - `"ce-project-tags-2026-10-09"`

  - `"efs-2026-10-01"`

  - `"google-managed-data-controls-2026-09-01"`

  - `"mcp-client-2026-11-21"`

  - `"platform-efs-attestation-2026-11-05"`

  - `"resumption-2026-10-08"`

  - `"thinking-display-titles-2026-12-01"`

  - `"user-profiles-billing-2026-10-01"`

- `"anthropic-workspace-id": optional string`

  Optional header to select the Workspace for this request. The value is a Workspace ID (for example, `wrkspc_011CZkZaBF1tNoB5wlCeusgy`).

  Only needed for credentials that can act on more than one Workspace. A credential that belongs to a specific Workspace may omit it; if sent, it must match that Workspace.
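
The headers above can be assembled so that the optional ones are sent only when they have a value. This is a minimal sketch: the `skill_headers` and `get_skill` helpers are hypothetical, several beta values are joined with commas in one header, and the two beta values in the demo call are picked from the list purely for illustration. It needs curl 7.55.0 or later, where `-H @-` reads headers from standard input.

```bash
# Hypothetical helper: print one header per line.
# Usage: skill_headers WORKSPACE_ID [BETA...]   (pass '' to omit the Workspace)
skill_headers() {
  local workspace="$1"
  shift
  printf 'anthropic-version: %s\n' '2026-10-21'
  printf 'Authorization: Bearer %s\n' "$ANTHROPIC_API_KEY"
  if [ "$#" -gt 0 ]; then
    local IFS=,   # multiple beta values are comma-separated
    printf 'anthropic-beta: %s\n' "$*"
  fi
  if [ -n "$workspace" ]; then
    printf 'anthropic-workspace-id: %s\n' "$workspace"
  fi
}

# Hypothetical helper: pipe the headers into curl.
# Usage: get_skill SKILL_ID WORKSPACE_ID [BETA...]
get_skill() {
  local skill_id="$1"
  shift
  skill_headers "$@" | curl -sS -H @- "https://api.anthropic.com/v1/skills/$skill_id"
}

# Dry run with a placeholder key: print the headers without calling the API.
ANTHROPIC_API_KEY=example-key skill_headers '' context-1m-2025-08-07 compact-2026-01-12
```

Passing headers through standard input also keeps the API key out of curl's command-line arguments, which other users on the machine may be able to see in the process list.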

## Returns

- `BetaSkill object`

  - `type: "skill"`

    Object type.

    For Skills, this is always `"skill"`.

    default: skill

  - `id: string`

    Unique identifier for the Skill.

    The format and length of IDs may change over time.

  - `created_at: string`

    ISO 8601 timestamp of when the Skill was created.

    format: date-time

  - `display_name: string`

    Human-readable, single-line label for the Skill, up to 255 characters. Always set: if omitted at creation, it is derived from the `name` field in the SKILL.md frontmatter. Not guaranteed to be unique.

  - `latest_version_id: string`

    ID of the newest Skill Version, which is what `latest` references resolve to. Always set, because a Skill holds at least one version.

  - `source: BetaSkillSource`

    Object describing where the Skill comes from. The origin is given by its `type` field.

    - `type: "custom" or "anthropic" or "anthropic_example" or "plugin"`

      Where the Skill comes from.

      Possible values:

      * `"custom"`: authored by the platform user; private to their workspace
      * `"anthropic"`: published by Anthropic; shared and read-only
      * `"anthropic_example"`: Anthropic-published sample Skill
      * `"plugin"`: resolved from an installed plugin

      - `"custom"`

      - `"anthropic"`

      - `"anthropic_example"`

      - `"plugin"`

  - `updated_at: string`

    ISO 8601 timestamp of when the Skill was last updated.

    format: date-time
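
A client will often branch on `source.type`. The following minimal sketch maps each documented value to its meaning. The `describe_source` helper is hypothetical, and the fallback branch is a defensive assumption that values beyond the four listed could appear later.

```bash
# Hypothetical helper: describe a source.type value; return 1 if it is not recognized.
describe_source() {
  case "$1" in
    custom)            echo "authored by the platform user; private to their workspace" ;;
    anthropic)         echo "published by Anthropic; shared and read-only" ;;
    anthropic_example) echo "Anthropic-published sample Skill" ;;
    plugin)            echo "resolved from an installed plugin" ;;
    *)
      # Assumption: handle undocumented values explicitly instead of guessing.
      echo "unrecognized source type: $1" >&2
      return 1
      ;;
  esac
}

describe_source anthropic
# prints published by Anthropic; shared and read-only
```

The patterns match whole strings, so `anthropic_example` is never mistaken for `anthropic`.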

## Errors

Each code below is the value of `error.details.error_code` in the response body.

Like any method, this one can also return the general [HTTP errors](https://platform.claude.com/docs/en/api/errors?sdk=http).

- `claude_code_key_creator_not_member` (HTTP status 400)

  The API key belongs to the Claude Code workspace, and the user who created it is no longer a member of the organization or of that workspace.

- `organization_on_hold` (HTTP status 400)

  Anthropic has disabled the organization for trust and safety reasons. An organization disabled for any other reason, such as billing, does not get this code. `appeal_url`, when present, is where the organization can appeal.
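
Both codes use HTTP status 400, so the status alone cannot tell them apart. The following minimal sketch reads the code from the response body instead. The `error_code` and `explain_error` helpers and their messages are hypothetical, and the sample body is trimmed to the `error.details.error_code` path rather than being a complete response. The regular expression assumes `error_code` appears as a key only once; a real JSON parser is the sturdier choice.

```bash
# Hypothetical helper: print the first "error_code" string value, or nothing.
error_code() {
  local re='"error_code"[[:space:]]*:[[:space:]]*"([^"]*)"'
  if [[ $1 =~ $re ]]; then
    printf '%s\n' "${BASH_REMATCH[1]}"
  fi
}

# Hypothetical helper: turn an error body into a short explanation.
explain_error() {
  case "$(error_code "$1")" in
    claude_code_key_creator_not_member)
      echo "key creator is no longer a member of the organization or workspace" ;;
    organization_on_hold)
      echo "organization disabled for trust and safety reasons" ;;
    *)
      echo "no endpoint-specific code; check the general HTTP errors" ;;
  esac
}

# Assumption: a trimmed sample body containing only the documented path.
sample='{"error": {"details": {"error_code": "organization_on_hold"}}}'
explain_error "$sample"
# prints organization disabled for trust and safety reasons
```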

## Example

```bash
# Requires SKILL_ID and ANTHROPIC_API_KEY to be set in the environment.
curl "https://api.anthropic.com/v1/skills/$SKILL_ID" \
    -H 'anthropic-version: 2026-10-21' \
    -H "Authorization: Bearer $ANTHROPIC_API_KEY"
```

### Response (200)

```json
{
  "id": "skill_01JAbcdefghijklmnopqrstuvw",
  "created_at": "2024-10-30T23:58:27.427722Z",
  "display_name": "display_name",
  "latest_version_id": "latest_version_id",
  "source": {
    "type": "custom"
  },
  "type": "skill",
  "updated_at": "2024-10-30T23:58:27.427722Z"
}
```
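
The response has two `type` fields: the top-level one is always `"skill"`, while the origin is nested under `source`. The following minimal sketch extracts the fields a script is likely to need from the sample response above. It assumes `jq` is installed, and the `summarize_skill` helper is hypothetical.

```bash
# Hypothetical helper (assumes jq): read a Skill object on stdin and print
# its ID, origin, and latest version ID as tab-separated values.
summarize_skill() {
  jq -r '[.id, .source.type, .latest_version_id] | @tsv'
}

# The sample response from this page, used here in place of a live request.
response='{
  "id": "skill_01JAbcdefghijklmnopqrstuvw",
  "created_at": "2024-10-30T23:58:27.427722Z",
  "display_name": "display_name",
  "latest_version_id": "latest_version_id",
  "source": {"type": "custom"},
  "type": "skill",
  "updated_at": "2024-10-30T23:58:27.427722Z"
}'

printf '%s\n' "$response" | summarize_skill
```

For a live request, pipe the output of the `curl` command into `summarize_skill`. Key scripts on `id` rather than `display_name`, since display names are not unique.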

## Example (Claude Platform on AWS)

```bash
# Signs the request with AWS SigV4; AWS_SESSION_TOKEN applies to temporary credentials.
curl "https://aws-external-anthropic.$AWS_REGION.api.aws/v1/skills/$SKILL_ID" \
    -H 'anthropic-version: 2026-10-21' \
    --aws-sigv4 "aws:amz:$AWS_REGION:aws-external-anthropic" \
    --user "$AWS_ACCESS_KEY_ID:$AWS_SECRET_ACCESS_KEY" \
    -H "x-amz-security-token: $AWS_SESSION_TOKEN" \
    -H "anthropic-workspace-id: $ANTHROPIC_AWS_WORKSPACE_ID"
```

## Example (Google Cloud, Anthropic managed)

```bash
# Authenticates with an access token from gcloud Application Default Credentials.
curl "https://claude.googleapis.com/v1/projects/$ANTHROPIC_GOOGLE_CLOUD_PROJECT/locations/global/workspaces/$ANTHROPIC_GOOGLE_CLOUD_WORKSPACE_ID/invoke/v1/skills/$SKILL_ID" \
    -H 'anthropic-version: 2026-10-21' \
    -H "Authorization: Bearer $(gcloud auth application-default print-access-token)"
```

## Example (Microsoft Foundry)

```bash
# Authenticates with the Foundry API key in the api-key header.
curl "https://$ANTHROPIC_FOUNDRY_RESOURCE.services.ai.azure.com/anthropic/v1/skills/$SKILL_ID" \
    -H 'anthropic-version: 2026-10-21' \
    -H "api-key: $ANTHROPIC_FOUNDRY_API_KEY"
```
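
All four platform examples end in the same `/v1/skills/{skill_id}` path and differ in base URL and authentication. A script that targets several platforms could select the base URL as in this minimal sketch. The helper names, the platform labels, and the `us-east-1` region are hypothetical; the URLs and environment variable names come from the examples above. Authentication still has to follow the matching example.

```bash
# Hypothetical helper: print the base URL for a platform label.
skills_base_url() {
  case "$1" in
    anthropic) echo "https://api.anthropic.com" ;;
    aws)       echo "https://aws-external-anthropic.${AWS_REGION}.api.aws" ;;
    gcp)       echo "https://claude.googleapis.com/v1/projects/${ANTHROPIC_GOOGLE_CLOUD_PROJECT}/locations/global/workspaces/${ANTHROPIC_GOOGLE_CLOUD_WORKSPACE_ID}/invoke" ;;
    foundry)   echo "https://${ANTHROPIC_FOUNDRY_RESOURCE}.services.ai.azure.com/anthropic" ;;
    *)
      echo "unknown platform: $1" >&2
      return 1
      ;;
  esac
}

# Hypothetical helper: append the shared endpoint path to the base URL.
# Usage: skill_endpoint PLATFORM SKILL_ID
skill_endpoint() {
  local base
  base="$(skills_base_url "$1")" || return 1
  printf '%s/v1/skills/%s\n' "$base" "$2"
}

# Assumption: us-east-1 is only an illustrative region.
AWS_REGION=us-east-1 skill_endpoint aws skill_01JAbcdefghijklmnopqrstuvw
# prints https://aws-external-anthropic.us-east-1.api.aws/v1/skills/skill_01JAbcdefghijklmnopqrstuvw
```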