---
title: Get Skill Usage
url: https://platform.claude.com/docs/en/api/beta/organization/analytics/skills/list
---

# Get Skill Usage

**GET** `/v1/organizations/analytics/skills`

Get per-skill usage for a given day or date range, with cursor-based pagination.

Returns skill usage metrics for the organization, sorted by skill name by default.
Use `group_by[]` to break usage out per member, per RBAC group, or per
product surface, and `filter[]` to scope results; the parameter
descriptions list the supported dimensions. Available to organizations
on a Claude Enterprise plan. Requires an API key with the
`read:analytics` scope.
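
A minimal sketch of a single-day request that combines `group_by[]` and `filter[]`, breaking one RBAC group's usage out by product surface. The function name `skill_usage_by_product`, its arguments, and the sample date and group id are illustrative assumptions, and the API key is assumed to be in `ANTHROPIC_API_KEY`.

```bash
# Hypothetical helper: one day of skill usage for one RBAC group,
# grouped by product surface.
skill_usage_by_product() {
  local day="$1" group_id="$2"
  # -G sends the --data-urlencode pairs as the query string of a GET request.
  curl -sS -G https://api.anthropic.com/v1/organizations/analytics/skills \
    -H 'anthropic-version: 2026-10-21' \
    -H "Authorization: Bearer $ANTHROPIC_API_KEY" \
    --data-urlencode "date=$day" \
    --data-urlencode 'group_by[]=product' \
    --data-urlencode "filter[]=rbac_group_id:$group_id"
}

# Usage (placeholder date and group id):
# skill_usage_by_product 2026-02-01 rbac_group_example
```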

## Query parameters

- `date: optional string`

  UTC date in YYYY-MM-DD format. The day to get skill usage for. Data is typically available with a 1-day lag (varies by query; the error for a too-recent date names the latest available day) and may be revised by a few percent over the following days. No earlier than 2026-01-01.

  format: date

- `ending_date: optional string`

  UTC date in YYYY-MM-DD format. End of the date range (exclusive); only valid with `starting_date`, and at most 366 days after it. Data is typically available with a 1-day lag (varies by query; the error for a too-recent date names the latest available day), so this can be at most today. Defaults to today when omitted; the default is resolved once when the first page is served and reused for the rest of the pagination sequence.

  format: date

- `"filter[]": optional array of string`

  Filters as `dimension:value`, e.g. `filter[]=rbac_group_id:{id}`. Repeat the parameter within a dimension for OR and across dimensions for AND. An unsupported dimension returns 400. At most 100 entries. Supported dimensions on this endpoint and their value forms:

  - `product`: one of `chat_cowork_unified`, `chat`, `claude_code`, `cowork`, or `office_agent`. `chat_cowork_unified` is accepted only where Chat and Cowork unified is available.

  - `rbac_group_id`: the tagged id (`rbac_group_...`, as emitted in responses and by the spend-limits API) or a bare group UUID. Matches users who held the group at any point during each covered UTC day (time-of-usage attribution).

  - `share_status`: one of `organization`, `private`, or `public`.

  - `skill_name`: matches case-insensitively.

  - `user_id`: a tagged user id (`user_...`), as emitted in responses.

  maxItems: 100

- `"group_by[]": optional array of BetaAnalyticsSkillGroupBy`

  Dimensions to break results out by (e.g. `group_by[]=user_id`). Supported on this endpoint: `product`, `rbac_group_id`, `user_id`. Grouped rows carry the requested dimension values as additional fields and paginate like ungrouped responses via `next_page`; an unsupported dimension returns 400. `rbac_group_id` attributes a user to every group they held at any point during each covered UTC day, so grouped rows are not an exclusive partition and can sum above org-level totals. At most 100 entries.

  maxItems: 100

  - `"product"`

  - `"rbac_group_id"`

  - `"user_id"`

- `limit: optional number`

  Number of results per page (1-1000, default 100).

  minimum: 1, maximum: 1000

- `order: optional BetaAnalyticsOrder`

  Sort direction: `asc` or `desc`. Defaults to `asc` for the endpoint's sort column and to `desc` when `order_by` names a metric (a top-N ranking). Applies to `order_by`, or to the endpoint's default sort field when `order_by` is omitted.

  - `"asc"`

  - `"desc"`

- `order_by: optional string`

  Sort field. Supported on this endpoint: `skill_name`, `attributed_list_price`, `distinct_user_count`, `estimated_overage_spend`, `invocation_count`. An unsupported value returns 400. The default is `skill_name`. Sending `order_by=skill_name` explicitly, or sending `order` without `order_by`, returns 400 if the request also has `group_by[]` or a filter on `product`, `rbac_group_id`, or `user_id`.

- `page: optional string`

  Opaque cursor from a previous response's `next_page` field.

- `starting_date: optional string`

  UTC date in YYYY-MM-DD format. Start of a date range (inclusive). Use either `date` or `starting_date`, not both. No earlier than 2026-01-01.

  Enables rollup mode, which returns one row per entity aggregated over the whole range. Addable counters are summed across days. A distinct count is never summed where summing could double-count; its range value is instead recomputed exactly over the window, approximated (typical error under 2%), or null. Creation-event counts, whose per-day values cannot overlap, are per-day sums that are themselves exact. Each field's own description says which behavior applies.

  Data is typically available with a 1-day lag (varies by query; the error for a too-recent date names the latest available day) and may be revised by a few percent over the following days.

  format: date
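
These parameters can be combined into a top-N ranking over a date range. A minimal sketch, assuming the API key is in `ANTHROPIC_API_KEY`; the function name `top_shared_skills`, its arguments, and the sample dates are illustrative.

```bash
# Hypothetical helper: the N most-invoked shared skills over a date range.
top_shared_skills() {
  local start="$1" end="$2" n="${3:-10}"
  # The two share_status filters are ORed because they name the same dimension.
  # order is omitted, so a metric order_by defaults to descending.
  curl -sS -G https://api.anthropic.com/v1/organizations/analytics/skills \
    -H 'anthropic-version: 2026-10-21' \
    -H "Authorization: Bearer $ANTHROPIC_API_KEY" \
    --data-urlencode "starting_date=$start" \
    --data-urlencode "ending_date=$end" \
    --data-urlencode 'filter[]=share_status:organization' \
    --data-urlencode 'filter[]=share_status:public' \
    --data-urlencode 'order_by=invocation_count' \
    --data-urlencode "limit=$n"
}

# Usage: ending_date is exclusive, so this covers all of February 2026.
# top_shared_skills 2026-02-01 2026-03-01 5
```

`invocation_count` is null when invocation reporting is not enabled for the organization; `distinct_user_count` is a non-nullable metric to rank by in that case.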

## Headers

- `"anthropic-version": optional string`

  The version of the Claude API you want to use.

  Read more about [versioning and our version history](https://platform.claude.com/docs/en/api/versioning?sdk=http).

## Returns

- `data: array of BetaAnalyticsSkillActivity`

  - `attributed_list_price: string or null`

    List-price (rate-card) value of the member requests attributed to this skill, as a decimal string in the minor unit of `currency` (cents for USD). It comes from Claude Code, Cowork, and Office Agent request-level attribution and measures the value of requests that involved the skill, not the skill's incremental cost. Unlike `estimated_overage_spend`, it reflects usage value regardless of how the usage was funded (seat-covered usage counts), but it is undiscounted and does not tie to billed spend or the organization's spend reporting.

    claude.ai chat usage carries no request-level attribution and contributes nothing, so on ungrouped rows the value covers only the Claude Code, Cowork, and Office Agent share. The field is null on `chat` product rows, on ungrouped rows with no attributable usage, and under the same conditions as `estimated_overage_spend` (spend reporting not enabled for this organization, or `office_agent` product cuts dated before 2026-06-18, the Office Agent attribution data start). "0" means attributable usage existed but none was attributed to this skill.

    Addable across days: date-range rollup mode returns the window's sum. With `group_by[]` or `filter[]`, both this amount and `estimated_overage_spend` can total below the ungrouped value for the same skill over the same date or range, because spend attributed to a member–skill pair with no counted usage on that day is excluded from those cuts.

  - `chat_metrics: BetaAnalyticsSkillChatMetrics`

    Claude.ai activity metrics for a single skill on a given day.

    - `distinct_conversation_skill_used_count: number or null`

      Number of distinct conversations in which the skill was used. A skill counts as used only when it is explicitly activated — the model (or the user, via the skill's slash command) invokes it, reading its instructions into context as part of that activation. Skills that are merely installed or listed as available, or whose content reaches the context without an activation (preloaded, hook-injected, or read as a plain file), are not counted. Approximate (typical error <2%) in date-range mode. Null on aggregated rows where a distinct count cannot be computed.

  - `claude_code_metrics: BetaAnalyticsSkillClaudeCodeMetrics`

    Claude Code activity metrics for a single skill on a given day.

    - `distinct_session_skill_used_count: number or null`

      Number of distinct Claude Code sessions in which the skill was used. A skill counts as used only when it is explicitly activated — the model (or the user, via the skill's slash command) invokes it, reading its instructions into context as part of that activation. Skills that are merely installed or listed as available, or whose content reaches the context without an activation (preloaded, hook-injected, or read as a plain file), are not counted. Approximate (typical error <2%) in date-range mode. Null on aggregated rows where a distinct count cannot be computed.

  - `cowork_metrics: BetaAnalyticsSkillCoworkMetrics`

    Cowork activity metrics for a single skill on a given day.

    - `distinct_session_skill_used_count: number or null`

      Number of distinct Cowork sessions in which the skill was used. A skill counts as used only when it is explicitly activated — the model (or the user, via the skill's slash command) invokes it, reading its instructions into context as part of that activation. Skills that are merely installed or listed as available, or whose content reaches the context without an activation (preloaded, hook-injected, or read as a plain file), are not counted. Approximate (typical error <2%) in date-range mode. Null on aggregated rows where a distinct count cannot be computed.

  - `currency: string or null`

    Currency for this row's monetary fields (`estimated_overage_spend` and `attributed_list_price`), as an uppercase ISO-4217 code. Always "USD" when either amount is populated; null whenever both amounts are null.

  - `distinct_user_count: number`

    Number of distinct users who used the skill on the requested day or, in date-range mode, over the requested window. The range value is recomputed as an exact distinct count over the window, never a sum of per-day values. A skill counts as used only when it is explicitly activated: the model (or the user, via the skill's slash command) invokes it, reading its instructions into context as part of that activation. Skills that are merely installed or listed as available, or whose content reaches the context without an activation (preloaded, hook-injected, or read as a plain file), are not counted.

  - `enable_count: number or null`

    Number of distinct accounts that enabled this skill on the requested day (claude.ai only; the skill analog of plugin `install_count`). The count is org-wide. Null when enable reporting is not enabled for this organization, or when the request scopes to `user_id`, `rbac_group_id`, or `product` via `group_by[]` or `filter[]` (an org-wide count would be misleading on per-cut rows). This is a distinct count, not an event count: summing across days double-counts members who enable the skill on more than one day, so it is also null in date-range rollup mode (`starting_date`/`ending_date`).

  - `estimated_overage_spend: string or null`

    Estimated overage spend attributed to this skill, as a decimal string in the minor unit of `currency` (cents for USD; "1250" is $12.50, fractional cents possible). The value allocates each member's daily post-discount, pre-credit metered overage spend across the skills the member used. It uses the same cost basis as the organization's spend reporting and the Cost & Usage API, so per-skill figures are directly comparable. Spend with no skill attribution, including any member-day without skill invocations, is not represented, so skill rows sum to at most those totals.

    Overage only: usage covered by included seat allowances bills nothing and allocates $0 here; see `attributed_list_price` for the funding-independent usage value. Claude Code, Cowork, and Office Agent spend uses request-level skill attribution; claude.ai chat spend is approximated in proportion to skill-invoking messages. This is an estimate, not a billing number, and it is the cost of the requests or messages that involved the skill, not the skill's incremental cost (the same request would still have cost something without the skill active).

    "0" means no overage spend was attributed. Null when spend reporting is not enabled for this organization, and on `office_agent` product cuts dated before 2026-06-18 (the Office Agent attribution data start).

    Addable across days: date-range rollup mode (`starting_date`/`ending_date`) returns the window's sum. With `group_by[]=user_id`, each row carries the user's own attributed spend. With `group_by[]` or `filter[]`, both this amount and `attributed_list_price` can total below the ungrouped value for the same skill over the same date or range, because spend attributed to a member–skill pair with no counted usage on that day is excluded from those cuts.

  - `invocation_count: number or null`

    Total number of times this skill was invoked on the requested day (the skill analog of plugin `invocation_count`). Unlike `distinct_user_count`, which counts users, this counts uses. A skill counts as used only when it is explicitly activated: the model (or the user, via the skill's slash command) invokes it, reading its instructions into context as part of that activation. Skills that are merely installed or listed as available, or whose content reaches the context without an activation (preloaded, hook-injected, or read as a plain file), are not counted. Null when invocation reporting is not enabled for this organization. Addable across days: date-range rollup mode (`starting_date`/`ending_date`) returns the total uses in the window directly.

  - `office_metrics: BetaAnalyticsSkillOfficeMetrics`

    Office Agent activity metrics for a single skill on a given day, broken out by Office product.

    - `excel: BetaAnalyticsSkillOfficeProductMetrics`

      Office Agent activity metrics for a single skill on a given day within one Office product.

      - `distinct_session_skill_used_count: number or null`

        Number of distinct Office Agent sessions in which the skill was used. A skill counts as used only when it is explicitly activated — the model (or the user, via the skill's slash command) invokes it, reading its instructions into context as part of that activation. Skills that are merely installed or listed as available, or whose content reaches the context without an activation (preloaded, hook-injected, or read as a plain file), are not counted. Approximate (typical error <2%) in date-range mode. Null on aggregated rows where a distinct count cannot be computed.

    - `outlook: BetaAnalyticsSkillOfficeProductMetrics`

      Office Agent activity metrics for a single skill on a given day within one Office product.

    - `powerpoint: BetaAnalyticsSkillOfficeProductMetrics`

      Office Agent activity metrics for a single skill on a given day within one Office product.

    - `word: BetaAnalyticsSkillOfficeProductMetrics`

      Office Agent activity metrics for a single skill on a given day within one Office product.

  - `plugin_id: string or null`

    ID of the plugin that the skill came from, as the Plugins API returns it. Null if that isn't known, and for Anthropic's plugins.

  - `share_status: "organization" or "private" or "public" or null`

    Skill share status (claude.ai only): one of `private`, `organization`, or `public`. Null for skills used only in Claude Code or Office (no per-skill share-status concept) and when share-status reporting is not yet available for the organization. Filterable via `filter[]=share_status:{value}`.

    - `"organization"`

    - `"private"`

    - `"public"`

  - `skill_display_name: string or null`

    Human-readable display name for rows whose `skill_name` is an opaque skill id (user and organization skill types and plugin-delivered skills, whose user-defined names are generally withheld from usage reports). Names resolve for organization-shared skills and for skills delivered by the organization's own plugins (its plugin marketplaces and its library); plugin skill names are shown without their 'plugin:' prefix. The literal 'unknown' bucket row gets a fixed 'Unknown skill' label.

    For a member's own skill (private or personal-plugin) the field is null, unless the skill's owner used it from Claude Code or Cowork in the requested period, in which case it shows the name that client reported at the time. Apart from that, the names of members' own skills are not disclosed to analytics-key holders.

    Also null for Anthropic-provided plugin skills (not resolved), for an organization skill or plugin whose name can no longer be found (for example, one since deleted), when `skill_name` is already a display name, or when display-name resolution is not enabled for this organization.

  - `skill_name: string`

    Name of the skill, or an opaque skill id for some skill types (see `skill_display_name`).

  - `chat_cowork_unified_metrics: optional BetaAnalyticsSkillChatCoworkUnifiedMetrics or null`

    Skill use recorded while members had Chat and Cowork unified (Cowork's features inside claude.ai chat) turned on, split into chat conversations and Cowork sessions. A count is null in date-range mode where it cannot be computed. Omitted from the response where Chat and Cowork unified is not available.

    - `chat: BetaAnalyticsSkillChatCoworkUnifiedChatMetrics`

      A skill's use in chat conversations recorded while members had
      Chat and Cowork unified turned on.

      - `distinct_conversation_skill_used_count: number or null`

        Same measure as `chat_metrics.distinct_conversation_skill_used_count`, for activity recorded while members had Chat and Cowork unified turned on. Approximate (typical error <2%) in date-range mode. Null on aggregated rows where a distinct count cannot be computed.

    - `sessions: BetaAnalyticsSkillChatCoworkUnifiedSessionsMetrics`

      A skill's use in Cowork sessions recorded while members had Chat
      and Cowork unified turned on.

      - `distinct_session_skill_used_count: number or null`

        Same measure as `cowork_metrics.distinct_session_skill_used_count`, for activity recorded while members had Chat and Cowork unified turned on. Approximate (typical error <2%) in date-range mode. Null on aggregated rows where a distinct count cannot be computed.

  - `product: optional string or null`

    Product that produced this row's activity: one of `chat`, `claude_code`, `cowork`, `office_agent`, or `chat_cowork_unified` (Chat and Cowork unified). These are the canonical Cost & Usage product names; an `office_agent` row's per-surface breakdown is in its `office_metrics`. On `/plugins` only `cowork`, `claude_code` and `chat_cowork_unified` occur (the only surfaces with plugin attribution); on `/artifacts` only `chat`, `claude_code`, `cowork` and `chat_cowork_unified` occur (the surfaces that create artifacts); `/apps/chat/projects` does not support the product dimension (a `product` entry in `group_by[]` or `filter[]` there is rejected). Present only when the request grouped by `product`.

  - `rbac_group_id: optional string or null`

    Tagged RBAC group identifier (`rbac_group_...`), matching the spend-limits API spelling. Present only when the request grouped by `rbac_group_id`.

  - `rbac_group_name: optional string or null`

    Resolved RBAC group display name, alongside `rbac_group_id` when name resolution is available. Null if the group has been deleted or its name could not be resolved; `rbac_group_id` remains the stable key.

  - `user_id: optional string or null`

    Tagged user identifier (e.g. `user_...`). Present only when the request grouped by `user_id`.

- `next_page: string or null`

  Opaque cursor for the next page, or null if there are no more results.
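
The monetary fields (`estimated_overage_spend` and `attributed_list_price`) are decimal strings in minor units, and null carries a different meaning from "0". A small sketch of formatting them for display, assuming `currency` is "USD" and that a JSON null reaches the script as the literal text `null`; the function name `format_usd` and the `n/a` label are illustrative.

```bash
# Hypothetical helper: render a cents string as dollars.
format_usd() {
  local cents="$1"
  # Assumption: a JSON null is passed in as the text "null".
  if [ "$cents" = "null" ]; then
    echo "n/a"
    return
  fi
  # Four decimal places keep fractional cents visible.
  LC_ALL=C awk -v cents="$cents" 'BEGIN { printf "$%.4f\n", cents / 100 }'
}

format_usd 1250   # prints $12.5000
format_usd 37.5   # prints $0.3750
format_usd 0      # prints $0.0000
format_usd null   # prints n/a
```

`awk` uses floating-point arithmetic, which is adequate for display; totals over many rows are safer with a decimal type.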

## Example

```bash
curl https://api.anthropic.com/v1/organizations/analytics/skills \
    -H 'anthropic-version: 2026-10-21' \
    -H "Authorization: Bearer $ANTHROPIC_API_KEY"
```
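
One way to reduce the JSON response to a readable summary is to pipe it through `jq`. A sketch, assuming `jq` is installed; the function name `summarize_skills`, the column choice, and the `n/a` label are illustrative.

```bash
# Hypothetical helper: read a response on stdin and print one
# tab-separated line per row (name, distinct users, invocations).
summarize_skills() {
  # // substitutes only for null or false, so an invocation_count of 0 stays 0.
  jq -r '.data[]
    | [(.skill_display_name // .skill_name),
       .distinct_user_count,
       (.invocation_count // "n/a")]
    | @tsv'
}

# Usage, with a response saved to a hypothetical file:
# summarize_skills < response.json
```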

### Response (200)

```json
{
  "data": [
    {
      "attributed_list_price": "attributed_list_price",
      "chat_metrics": {
        "distinct_conversation_skill_used_count": 0
      },
      "claude_code_metrics": {
        "distinct_session_skill_used_count": 0
      },
      "cowork_metrics": {
        "distinct_session_skill_used_count": 0
      },
      "currency": "currency",
      "distinct_user_count": 0,
      "enable_count": 0,
      "estimated_overage_spend": "estimated_overage_spend",
      "invocation_count": 0,
      "office_metrics": {
        "excel": {
          "distinct_session_skill_used_count": 0
        },
        "outlook": {
          "distinct_session_skill_used_count": 0
        },
        "powerpoint": {
          "distinct_session_skill_used_count": 0
        },
        "word": {
          "distinct_session_skill_used_count": 0
        }
      },
      "plugin_id": "plugin_id",
      "share_status": "organization",
      "skill_display_name": "skill_display_name",
      "skill_name": "skill_name",
      "chat_cowork_unified_metrics": {
        "chat": {
          "distinct_conversation_skill_used_count": 0
        },
        "sessions": {
          "distinct_session_skill_used_count": 0
        }
      },
      "product": "product",
      "rbac_group_id": "rbac_group_id",
      "rbac_group_name": "rbac_group_name",
      "user_id": "user_id"
    }
  ],
  "next_page": "next_page"
}
```
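
To read every row, pass each response's `next_page` value back as `page` until it is null. A minimal sketch, assuming `jq` is installed, the API key is in `ANTHROPIC_API_KEY`, and the other query parameters are resent unchanged with each page; the function name `fetch_all_skills` and the sample date are illustrative.

```bash
# Hypothetical helper: print every row for one day, one JSON object per line.
fetch_all_skills() {
  local day="$1" cursor="" body
  while :; do
    # Assumption: date and limit are resent on every page.
    # page is added only once a cursor is known; -f makes HTTP errors fail.
    body="$(curl -fsS -G https://api.anthropic.com/v1/organizations/analytics/skills \
      -H 'anthropic-version: 2026-10-21' \
      -H "Authorization: Bearer $ANTHROPIC_API_KEY" \
      --data-urlencode "date=$day" \
      --data-urlencode 'limit=1000' \
      ${cursor:+--data-urlencode "page=$cursor"})" || return 1
    printf '%s\n' "$body" | jq -c '.data[]'
    # A null next_page yields an empty string, which ends the loop.
    cursor="$(printf '%s\n' "$body" | jq -r '.next_page // empty')"
    [ -n "$cursor" ] || break
  done
}

# Usage (placeholder date):
# fetch_all_skills 2026-02-01
```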