---
title: Get Skill Version
url: https://platform.claude.com/docs/en/api/beta/skills/versions/retrieve
---

# Get Skill Version

**GET** `/v1/skills/{skill_id}/versions/{version}`

Retrieves a single version of a skill.

## Path parameters

- `skill_id: string`

  Unique identifier for the skill.

  The format and length of IDs may change over time.

- `version: string`

  Identifies the skill version: a version ID, or the literal `latest` for the skill's most recent version.

  Requests carrying the `skills-2025-10-02` beta header address versions by their Unix epoch timestamp instead (e.g., "1759178010641129").
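
The two path parameters can be combined into a request URL as in this minimal sketch. The helper name `skill_version_url` is hypothetical.

```bash
# Hypothetical helper: print the URL for a skill ID ($1) and a version ($2).
# The version falls back to the literal "latest" when omitted.
skill_version_url() {
  printf 'https://api.anthropic.com/v1/skills/%s/versions/%s\n' "$1" "${2:-latest}"
}

skill_version_url skill_01JAbcdefghijklmnopqrstuvw
# → https://api.anthropic.com/v1/skills/skill_01JAbcdefghijklmnopqrstuvw/versions/latest
```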

## Headers

- `"anthropic-version": optional string`

  The version of the Claude API you want to use.

  Read more in the [versioning guide and version history](https://platform.claude.com/docs/en/api/versioning?sdk=http).

- `"anthropic-beta": optional array of AnthropicBeta`

  Optional header to specify the beta version(s) you want to use.

  - `string`

  - `"computer-use-2024-10-22"`

  - `"computer-use-2025-01-24"`

  - `"output-128k-2025-02-19"`

  - `"mcp-client-2025-04-04"`

  - `"mcp-client-2025-11-20"`

  - `"dev-full-thinking-2025-05-14"`

  - `"interleaved-thinking-2025-05-14"`

  - `"code-execution-2025-05-22"`

  - `"context-1m-2025-08-07"`

  - `"context-management-2025-06-27"`

  - `"model-context-window-exceeded-2025-08-26"`

  - `"fast-mode-2026-02-01"`

  - `"output-300k-2026-03-24"`

  - `"user-profiles-2026-03-24"`

  - `"user-profiles-2026-08-18"`

  - `"user-profiles-2026-09-04"`

  - `"advisor-tool-2026-03-01"`

  - `"managed-agents-2026-04-01"`

  - `"dreaming-2026-04-21"`

  - `"thinking-token-count-2026-05-13"`

  - `"server-side-fallback-2026-06-01"`

  - `"server-side-fallback-2026-07-01"`

  - `"fallback-credit-2026-06-01"`

  - `"fallback-credit-2026-07-01"`

  - `"agent-memory-2026-07-22"`

  - `"mid-conversation-tool-changes-2026-07-01"`

  - `"compact-2026-01-12"`

  - `"computer-use-2025-11-24"`

  - `"mcp-tunnels-2026-06-22"`

  - `"structured-outputs-2025-11-13"`

  - `"task-budgets-2026-03-13"`

  - `"thinking-display-updates-2026-08-18"`

  - `"mid-conversation-output-config-2026-07-01"`

  - `"thinking-binding-controls-2026-08-01"`

  - `"mid-conversation-system-clear-at-2026-08-21"`

  - `"compact-2026-09-04"`

  - `"inline-tools-2026-09-15"`

  - `"mcp-client-2026-09-15"`

  - `"ce-plugins-2026-09-01"`

  - `"spend-limit-reads-2026-09-26"`

  - `"telemetry-destinations-2026-08-11"`

  - `"webhooks-2026-10-07"`

  - `"admin-user-sign-out-2026-10-08"`

  - `"message-threads-2026-08-12"`

  - `"analytics-usage-cost-2026-08-24"`

  - `"experimental-claude-tag-2026-10-21"`

  - `"admin-ip-allowlist-2026-10-22"`

  - `"ce-claude-code-managed-settings-2026-10-06"`

  - `"ce-connectors-2026-09-16"`

  - `"ce-project-tags-2026-10-09"`

  - `"efs-2026-10-01"`

  - `"google-managed-data-controls-2026-09-01"`

  - `"mcp-client-2026-11-21"`

  - `"platform-efs-attestation-2026-11-05"`

  - `"resumption-2026-10-08"`

  - `"thinking-display-titles-2026-12-01"`

  - `"user-profiles-billing-2026-10-01"`

- `"anthropic-workspace-id": optional string`

  Optional header to select the Workspace for this request. The value is a Workspace ID (for example, `wrkspc_011CZkZaBF1tNoB5wlCeusgy`).

  Only needed for credentials that can act on more than one Workspace. A credential that belongs to a specific Workspace may omit it; if sent, it must match that Workspace.
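
One way to send the optional headers only when they apply is sketched here. The function `get_skill_version` is a hypothetical name, and several beta values are joined with commas in a single header.

```bash
# Hypothetical helper. Usage: get_skill_version SKILL_ID VERSION [BETA...]
get_skill_version() {
  local url="https://api.anthropic.com/v1/skills/$1/versions/$2"
  shift 2

  # Multiple beta values are sent as one comma-separated header.
  local betas
  betas=$(IFS=,; printf '%s' "$*")

  # Reuse the positional parameters as the list of curl options.
  set -- -H 'anthropic-version: 2026-10-21' \
         -H "Authorization: Bearer $ANTHROPIC_API_KEY"

  # Add the beta header only when at least one value was passed.
  if [ -n "$betas" ]; then
    set -- "$@" -H "anthropic-beta: $betas"
  fi

  # Add the Workspace header only when the variable is non-empty.
  if [ -n "${ANTHROPIC_WORKSPACE_ID:-}" ]; then
    set -- "$@" -H "anthropic-workspace-id: $ANTHROPIC_WORKSPACE_ID"
  fi

  curl "$url" "$@"
}
```

For example, `get_skill_version "$SKILL_ID" 1759178010641129 skills-2025-10-02` would address a version by timestamp, while `get_skill_version "$SKILL_ID" latest` sends no beta header.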

## Returns

- `BetaSkillVersion object`

  - `type: "skill_version"`

    Object type.

    For Skill Versions, this is always `"skill_version"`.

    default: skill_version

  - `id: string`

    Unique identifier for this Skill Version. Use the ID to address the version
    in paths and to pin it in references.

  - `created_at: string`

    ISO 8601 timestamp of when the skill was created.

    format: date-time

  - `description: string`

    Description of the skill version.

    This is extracted from the SKILL.md file in the skill upload.

  - `name: string`

    The Skill's immutable kebab-case slug, set at creation from the first
    upload's SKILL.md frontmatter `name` (or its enclosing directory). Every
    later upload must resolve to the same value. The slug is also the top-level
    directory of the Skill's mounted files and the base name of a downloaded
    archive.

  - `skill_id: string`

    Unique identifier for the skill.

    The format and length of IDs may change over time.
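
Because `name` is immutable, a local check before uploading a new version can catch a mismatch early. This is a rough sketch, not the server's resolution logic: both function names are hypothetical, and it reads only an unquoted single-line `name:` entry in the frontmatter.

```bash
# Hypothetical helper: print the frontmatter name of a skill directory ($1).
resolve_skill_name() {
  # Reads only an unquoted, single-line "name:" entry.
  awk '
    NR == 1 && $0 != "---" { exit }   # no frontmatter block
    NR > 1 && $0 == "---" { exit }    # end of the frontmatter block
    /^name:/ { sub(/^name:[ \t]*/, ""); print; exit }
  ' "$1/SKILL.md"
}

# Hypothetical helper: succeed when the frontmatter name in the directory ($1)
# matches the "name" value ($2) returned by the API.
matches_skill_name() {
  [ "$(resolve_skill_name "$1")" = "$2" ]
}
```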

## Errors

In addition to the codes listed in this section, any method can return the general [HTTP errors](https://platform.claude.com/docs/en/api/errors?sdk=http).

Each code below is the value of `error.details.error_code` in the response body.

- `claude_code_key_creator_not_member` (HTTP status 400)

  The API key belongs to the Claude Code workspace, and the user who created it is no longer a member of the organization or of that workspace.

- `organization_on_hold` (HTTP status 400)

  Anthropic has disabled the organization for trust and safety reasons. An organization disabled for any other reason, such as billing, does not receive this code. When present, `appeal_url` is the URL where the organization can appeal.
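
A client might branch on these codes as in the sketch that follows. The helpers `json_string` and `explain_error`, the messages, and the trimmed sample body are all hypothetical. The position of `appeal_url` in the body is not specified on this page, so the sketch matches keys by name wherever they appear.

```bash
# Hypothetical helper: print the string value of key $1 from JSON on stdin.
# Assumption: the key appears once and its value has no escaped quotes.
json_string() {
  sed -n 's/.*"'"$1"'"[[:space:]]*:[[:space:]]*"\([^"]*\)".*/\1/p'
}

# Hypothetical helper: read an error body on stdin and print a short summary.
explain_error() {
  local body code appeal
  body=$(cat)
  code=$(printf '%s\n' "$body" | json_string error_code)

  case "$code" in
    claude_code_key_creator_not_member)
      echo "Key creator is no longer a member"
      ;;
    organization_on_hold)
      # appeal_url is optional, so mention it only when it is present.
      appeal=$(printf '%s\n' "$body" | json_string appeal_url)
      echo "Organization is on hold${appeal:+, appeal at $appeal}"
      ;;
    *)
      echo "Other error"
      ;;
  esac
}

# Illustrative body, trimmed to the documented field.
echo '{"error": {"details": {"error_code": "organization_on_hold"}}}' | explain_error
# → Organization is on hold
```

The `sed` pattern keeps the sketch free of dependencies; a real JSON parser such as `jq` is the safer choice outside of quick scripts.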

## Example

```bash
curl "https://api.anthropic.com/v1/skills/$SKILL_ID/versions/$VERSION" \
    -H 'anthropic-version: 2026-10-21' \
    -H "Authorization: Bearer $ANTHROPIC_API_KEY"
```

### Response (200)

```json
{
  "id": "id",
  "created_at": "2024-10-30T23:58:27.427722Z",
  "description": "description",
  "name": "name",
  "skill_id": "skill_01JAbcdefghijklmnopqrstuvw",
  "type": "skill_version"
}
```
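
Since `latest` moves as new versions are uploaded, the `id` in this response can be captured once and reused to pin a version. A minimal sketch, with the hypothetical function name `resolve_latest_version` and assuming the body has a single `id` key as in the sample response:

```bash
# Hypothetical helper: print the ID of the most recent version of skill $1.
resolve_latest_version() {
  local body
  # -f makes curl exit non-zero on HTTP errors; -sS hides progress but keeps error messages.
  body=$(curl -fsS "https://api.anthropic.com/v1/skills/$1/versions/latest" \
      -H 'anthropic-version: 2026-10-21' \
      -H "Authorization: Bearer $ANTHROPIC_API_KEY") || return 1

  # Assumption: exactly one "id" key. The opening quote in the pattern keeps
  # it from matching "skill_id".
  printf '%s\n' "$body" |
    sed -n 's/.*"id"[[:space:]]*:[[:space:]]*"\([^"]*\)".*/\1/p'
}
```

Setting `VERSION=$(resolve_latest_version "$SKILL_ID")` would then keep later requests on the same version even if a newer one is uploaded.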

## Example (Claude Platform on AWS)

```bash
curl "https://aws-external-anthropic.$AWS_REGION.api.aws/v1/skills/$SKILL_ID/versions/$VERSION" \
    -H 'anthropic-version: 2026-10-21' \
    --aws-sigv4 "aws:amz:$AWS_REGION:aws-external-anthropic" \
    --user "$AWS_ACCESS_KEY_ID:$AWS_SECRET_ACCESS_KEY" \
    -H "x-amz-security-token: $AWS_SESSION_TOKEN" \
    -H "anthropic-workspace-id: $ANTHROPIC_AWS_WORKSPACE_ID"
```

## Example (Google Cloud, Anthropic managed)

```bash
curl "https://claude.googleapis.com/v1/projects/$ANTHROPIC_GOOGLE_CLOUD_PROJECT/locations/global/workspaces/$ANTHROPIC_GOOGLE_CLOUD_WORKSPACE_ID/invoke/v1/skills/$SKILL_ID/versions/$VERSION" \
    -H 'anthropic-version: 2026-10-21' \
    -H "Authorization: Bearer $(gcloud auth application-default print-access-token)"
```

## Example (Microsoft Foundry)

```bash
curl "https://$ANTHROPIC_FOUNDRY_RESOURCE.services.ai.azure.com/anthropic/v1/skills/$SKILL_ID/versions/$VERSION" \
    -H 'anthropic-version: 2026-10-21' \
    -H "api-key: $ANTHROPIC_FOUNDRY_API_KEY"
```
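
All four platform examples share the path `/v1/skills/{skill_id}/versions/{version}` and differ in base URL and authentication. A small sketch can factor out the base URL; the function `skills_base_url` and its platform labels are hypothetical, while the URLs come from the examples on this page.

```bash
# Hypothetical helper: print the base URL for a platform label ($1).
# The labels are illustrative and not part of the API.
skills_base_url() {
  case "$1" in
    anthropic)
      echo "https://api.anthropic.com"
      ;;
    aws)
      echo "https://aws-external-anthropic.$AWS_REGION.api.aws"
      ;;
    google)
      echo "https://claude.googleapis.com/v1/projects/$ANTHROPIC_GOOGLE_CLOUD_PROJECT/locations/global/workspaces/$ANTHROPIC_GOOGLE_CLOUD_WORKSPACE_ID/invoke"
      ;;
    foundry)
      echo "https://$ANTHROPIC_FOUNDRY_RESOURCE.services.ai.azure.com/anthropic"
      ;;
    *)
      echo "unknown platform: $1" >&2
      return 1
      ;;
  esac
}

# Append the shared path to get the full request URL.
echo "$(skills_base_url anthropic)/v1/skills/skill_01JAbcdefghijklmnopqrstuvw/versions/latest"
# → https://api.anthropic.com/v1/skills/skill_01JAbcdefghijklmnopqrstuvw/versions/latest
```

The helper covers only the URL; each platform still needs its own authentication options.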