---
title: Get Slack Channel
url: https://platform.claude.com/docs/en/api/beta/organization/claude_tag/slack_channels/retrieve
---

# Get Slack Channel

**GET** `/v1/organizations/claude_tag/slack_channels/{id}`

Get one Slack channel and its settings.

By default, `settings` holds what the channel itself stores: a setting that is null there is not set on the channel and is inherited. With `include_inherited=true`, `settings` holds what applies in the channel once the settings levels above it are taken into account. If a settings level cannot be read, the request fails with 503 rather than resolving against it.

Either way, `sources` names the settings level each value comes from. To tell the channel's own value from an inherited one, check its source, not whether it is null.
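
A minimal sketch of checking the source instead of the value, assuming `jq` is installed. The function name `setting_origins` and the labels `own`, `default`, `inherited`, and `none` are hypothetical. Counting only `slack_channel` as the channel's own value (so `slack_grid_channel` is reported as `inherited`) is an assumption.

```bash
# Hypothetical helper: reads a channel object (JSON) on stdin and prints
# "<setting> <origin>" for every setting that has a single source.
# Assumption: only the "slack_channel" source type counts as the channel's own value.
setting_origins() {
  # "instructions" is dropped because its source is an array, not one object.
  jq -r '.sources
    | del(.instructions)
    | to_entries[]
    | [.key,
       (if .value == null then "none"
        elif .value.type == "slack_channel" then "own"
        elif .value.type == "default" then "default"
        else "inherited" end)]
    | join(" ")'
}

# Usage, with a response saved to a hypothetical file:
#   setting_origins < channel.json
```

The filter never looks at `settings`, so it works the same way whether or not the response was requested with `include_inherited=true`.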

## Path parameters

- `id: string`

  The channel's identifier, starting with `slch_`.

## Query parameters

- `include_inherited: optional boolean`

  When `true`, `settings` holds what applies in the channel once the settings levels above it are taken into account, and every member of `sources` names the level a value comes from. When `false` or left out, `settings` holds what the channel itself stores.
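
A minimal sketch of requesting either view of the settings. The function name `get_channel` and the identifier `slch_example` are hypothetical. Treating a 503 as worth retrying, and the retry count of 3, are assumptions.

```bash
# Hypothetical helper: get_channel <channel id> [true|false]
# The second argument sets include_inherited and defaults to false.
get_channel() {
  local id="$1"
  local inherited="${2:-false}"
  # --fail exits nonzero on an HTTP error instead of printing its body.
  # --retry repeats transient failures, which include 503 (the count is an assumption).
  curl --silent --show-error --fail --retry 3 \
    "https://api.anthropic.com/v1/organizations/claude_tag/slack_channels/${id}?include_inherited=${inherited}" \
    -H 'anthropic-version: 2026-10-21' \
    -H 'anthropic-beta: experimental-claude-tag-2026-10-21' \
    -H "Authorization: Bearer $ANTHROPIC_API_KEY"
}

# Usage, with a hypothetical identifier:
#   get_channel slch_example         # what the channel itself stores
#   get_channel slch_example true    # what applies in the channel
```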

## Headers

- `"anthropic-version": optional string`

  The version of the Claude API you want to use.

  Read more about [versioning and our version history](https://platform.claude.com/docs/en/api/versioning?sdk=http).

- `"anthropic-beta": optional array of AnthropicBeta`

  This endpoint is in beta: requests must send `experimental-claude-tag-2026-10-21` in this header.

  - `string`

  - `"computer-use-2024-10-22"`

  - `"computer-use-2025-01-24"`

  - `"output-128k-2025-02-19"`

  - `"mcp-client-2025-04-04"`

  - `"mcp-client-2025-11-20"`

  - `"dev-full-thinking-2025-05-14"`

  - `"interleaved-thinking-2025-05-14"`

  - `"code-execution-2025-05-22"`

  - `"context-1m-2025-08-07"`

  - `"context-management-2025-06-27"`

  - `"model-context-window-exceeded-2025-08-26"`

  - `"fast-mode-2026-02-01"`

  - `"output-300k-2026-03-24"`

  - `"user-profiles-2026-03-24"`

  - `"user-profiles-2026-08-18"`

  - `"user-profiles-2026-09-04"`

  - `"advisor-tool-2026-03-01"`

  - `"managed-agents-2026-04-01"`

  - `"dreaming-2026-04-21"`

  - `"thinking-token-count-2026-05-13"`

  - `"server-side-fallback-2026-06-01"`

  - `"server-side-fallback-2026-07-01"`

  - `"fallback-credit-2026-06-01"`

  - `"fallback-credit-2026-07-01"`

  - `"agent-memory-2026-07-22"`

  - `"mid-conversation-tool-changes-2026-07-01"`

  - `"compact-2026-01-12"`

  - `"computer-use-2025-11-24"`

  - `"mcp-tunnels-2026-06-22"`

  - `"structured-outputs-2025-11-13"`

  - `"task-budgets-2026-03-13"`

  - `"thinking-display-updates-2026-08-18"`

  - `"mid-conversation-output-config-2026-07-01"`

  - `"thinking-binding-controls-2026-08-01"`

  - `"mid-conversation-system-clear-at-2026-08-21"`

  - `"compact-2026-09-04"`

  - `"inline-tools-2026-09-15"`

  - `"mcp-client-2026-09-15"`

  - `"ce-plugins-2026-09-01"`

  - `"spend-limit-reads-2026-09-26"`

  - `"telemetry-destinations-2026-08-11"`

  - `"webhooks-2026-10-07"`

  - `"admin-user-sign-out-2026-10-08"`

  - `"message-threads-2026-08-12"`

  - `"analytics-usage-cost-2026-08-24"`

  - `"experimental-claude-tag-2026-10-21"`

  - `"admin-ip-allowlist-2026-10-22"`

  - `"ce-claude-code-managed-settings-2026-10-06"`

  - `"ce-connectors-2026-09-16"`

  - `"ce-project-tags-2026-10-09"`

  - `"efs-2026-10-01"`

  - `"google-managed-data-controls-2026-09-01"`

  - `"mcp-client-2026-11-21"`

  - `"platform-efs-attestation-2026-11-05"`

  - `"resumption-2026-10-08"`

  - `"thinking-display-titles-2026-12-01"`

  - `"user-profiles-billing-2026-10-01"`

## Returns

- `BetaClaudeTagSlackChannel object`

  A Slack channel set up for Claude Tag, with the settings it stores or, with `include_inherited`, the settings that apply in it.

  - `type: "slack_channel"`

  - `id: string`

    The channel's identifier, starting with `slch_`. It stays the same for as long as the channel is set up, with one exception: a channel that is not configured can get a new identifier. A channel that is removed and set up again also gets a new one. The old identifier keeps returning 404; look the channel up by its Slack identifiers to find the new one.

  - `created_at: string`

    Time the channel was set up, by whichever route. It stays the same for as long as `id` does.

    format: date-time

  - `settings: BetaClaudeTagSettings`

    What the channel itself stores or, with `include_inherited`, what applies in it. `sources` names the settings level each value comes from.

    - `enabled: boolean or null`

      Whether Claude is on. The nearest settings level that sets it decides.

    - `environment_id: string or null`

      The environment Claude's sessions run in, starting with `env_`, or the identifier of a self-hosted runner pool, starting with `ccpool_`. The nearest settings level that sets it decides.

    - `guest_policy: BetaClaudeTagGuestPolicy or null`

      What Claude does in a channel while a Slack guest is in it. The nearest settings level that sets it decides.

      - `BetaClaudeTagGuestPolicyAllow object`

        Claude answers in the channel.

        - `type: "allow"`

      - `BetaClaudeTagGuestPolicyRestrict object`

        Claude does not answer in the channel.

        - `type: "restrict"`

      - `BetaClaudeTagGuestPolicyChannelOnly object`

        Claude answers with only the Bundles attached to the channel itself.

        - `type: "channel_only"`

    - `instructions: string or null`

      Instructions for Claude. Instructions add up: the text from every settings level that sets them is joined, broadest first.

    - `model: string or null`

      The model Claude uses: a model identifier or the name of a model line. The nearest settings level that sets it decides. When none does, Claude uses the product's default model.

    - `reply_mode: BetaClaudeTagReplyMode or null`

      How Claude takes part in the channel. Only a channel stores a reply mode, and no settings level passes one on, so it is always null on a workspace. Null on a channel means the channel has not stored one yet: Claude then follows the reply mode chosen in Slack if there is one, and `automatic` otherwise. A stored reply mode can be changed but never cleared.

      - `BetaClaudeTagReplyModeAutomatic object`

        Claude reads along and joins in when it can help, and pauses on its own in quiet or busy channels.

        - `type: "automatic"`

      - `BetaClaudeTagReplyModeMentionOnly object`

        Claude replies only when it is @-mentioned.

        - `type: "mention_only"`

      - `BetaClaudeTagReplyModeAlwaysAwake object`

        Like `automatic`, but Claude never pauses on its own. Available where it is enabled for the channel.

        - `type: "always_awake"`

      - `BetaClaudeTagReplyModeThread object`

        Every new top-level message in the channel gets its own reply from Claude, in a thread under it. Available where it is enabled for the channel, and only once Claude has been used in the channel.

        - `type: "thread"`

  - `slack: BetaClaudeTagSlackChannelIdentifiers`

    Slack's own identifiers for the channel.

    - `channel_id: string`

      Slack's identifier for the channel, starting with `C` or `G`, such as `C0456EFGH`.

      minLength: 2, maxLength: 32

    - `workspace_id: string`

      Slack's identifier for the workspace the channel is in, starting with `T`, such as `T0123ABCD`.

      minLength: 2, maxLength: 32

  - `sources: BetaClaudeTagSettingSources`

    For each setting, the settings level its value in `settings` comes from.

    - `enabled: BetaClaudeTagSettingSource or null`

      The settings level `enabled` comes from.

      - `BetaClaudeTagSlackChannelSettingSource object`

        The value comes from the addressed Slack channel itself.

        - `type: "slack_channel"`

        - `slack_channel_id: string`

          The channel's identifier, starting with `slch_`.

      - `BetaClaudeTagSlackWorkspaceSettingSource object`

        The value comes from a Slack workspace of the organization.

        - `type: "slack_workspace"`

        - `slack_workspace_id: string`

          The workspace's identifier, starting with `slws_`.

      - `BetaClaudeTagSlackParentChannelSettingSource object`

        The value comes from the channel that a code channel was started from. A parent channel contributes `instructions` and `environment_id` only.

        - `type: "slack_parent_channel"`

        - `slack_channel_id: string`

          The parent channel's identifier, starting with `slch_`.

      - `BetaClaudeTagSlackDefaultSettingSource object`

        The value comes from the organization's Slack defaults, which have no identifier.

        - `type: "slack_default"`

      - `BetaClaudeTagDefaultSettingSource object`

        No settings level sets a value, and the built-in default applies.

        - `type: "default"`

      - `BetaClaudeTagSlackGridChannelSettingSource object`

        The value comes from the addressed channel as it is set up under another workspace of its Enterprise Grid: a channel shared across the Grid keeps one Slack channel identifier in every workspace that sees it.

        - `type: "slack_grid_channel"`

        - `slack: BetaClaudeTagSlackChannelIdentifiers`

          Slack's own identifiers for the channel under that other workspace.

    - `environment_id: BetaClaudeTagSettingSource or null`

      The settings level `environment_id` comes from.

    - `guest_policy: BetaClaudeTagSettingSource or null`

      The settings level `guest_policy` comes from.

    - `instructions: array of BetaClaudeTagSettingSource`

      Every settings level that contributes text to `instructions`, broadest first, in the order their text is joined. Empty when none does.

      - `BetaClaudeTagSlackChannelSettingSource object`

        The value comes from the addressed Slack channel itself.

      - `BetaClaudeTagSlackWorkspaceSettingSource object`

        The value comes from a Slack workspace of the organization.

      - `BetaClaudeTagSlackParentChannelSettingSource object`

        The value comes from the channel that a code channel was started from. A parent channel contributes `instructions` and `environment_id` only.

      - `BetaClaudeTagSlackDefaultSettingSource object`

        The value comes from the organization's Slack defaults, which have no identifier.

      - `BetaClaudeTagDefaultSettingSource object`

        No settings level sets a value, and the built-in default applies.

      - `BetaClaudeTagSlackGridChannelSettingSource object`

        The value comes from the addressed channel as it is set up under another workspace of its Enterprise Grid: a channel shared across the Grid keeps one Slack channel identifier in every workspace that sees it.

    - `model: BetaClaudeTagSettingSource or null`

      The settings level `model` comes from.

    - `reply_mode: BetaClaudeTagSettingSource or null`

      The settings level `reply_mode` comes from: the channel, when it stores one. With `include_inherited=true` and no stored mode, it is `default`.

  - `updated_at: string`

    Time Claude Tag's record of the channel last changed. It moves on every change to a setting, and it can also move when data that no response includes changes. A later value therefore means the channel should be read again, not that a setting changed. Attaching or detaching a Bundle does not by itself move it.

    format: date-time
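
The settings above resolve in three ways: the nearest level decides, text from every level adds up, or (for `reply_mode`) a fixed fallback applies. A minimal sketch of those rules, not the service's implementation. The function names and sample values are hypothetical, and an empty string stands in for "not set".

```bash
# Hypothetical helpers. Arguments are settings levels, broadest first.
# In this sketch an empty string means the level does not set the value.

# enabled, environment_id, guest_policy, model: the nearest level that sets it decides.
nearest_value() {
  local result=""
  local value
  for value in "$@"; do
    # A nearer level overwrites a broader one.
    if [ -n "$value" ]; then result="$value"; fi
  done
  printf '%s\n' "$result"
}

# instructions: every level that sets text contributes, broadest first.
# Prints each level's text in the order it is joined.
joined_instructions() {
  local value
  for value in "$@"; do
    if [ -n "$value" ]; then printf '%s\n' "$value"; fi
  done
}

# reply_mode: the stored mode, else the mode chosen in Slack, else automatic.
effective_reply_mode() {
  printf '%s\n' "${1:-${2:-automatic}}"
}

nearest_value "model-a" "model-b" ""   # prints model-b
effective_reply_mode "" ""             # prints automatic
```

In practice, `include_inherited=true` returns the resolved values, so a caller does not need to repeat this logic, except for `reply_mode`, which is null unless the channel itself stores one.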

## Errors

Any method can also return the general [HTTP errors](https://platform.claude.com/docs/en/api/errors?sdk=http).

Each code below is the value of `error.details.error_code` in the response body.

- `api_key_scope_missing` (HTTP status 403)

  The API key lacks the scope the request needs: `read:claude_tag` for a read, `write:claude_tag` for a change.

- `claude_tag_writes_not_enabled` (HTTP status 403)

  Changes through the Claude Tag API are not enabled for the organization.

- `compliance_configuration_restricted` (HTTP status 403)

  The organization's compliance configuration does not let Claude Tag store anything new.

- `organization_level_scoped_api_key_required` (HTTP status 403)

  The credential is not a scoped API key that is bound at the organization level.
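
All four codes share HTTP status 403, so the status alone does not say what went wrong. A minimal sketch of branching on `error.details.error_code`, assuming `jq` is installed. The function names and message wording are hypothetical.

```bash
# Hypothetical helper: reads an error body (JSON) on stdin and prints its code,
# or nothing when the body carries no error.details.error_code.
error_code() {
  jq -r '.error.details.error_code // empty'
}

# Hypothetical helper: turns a code into a short message (wording is an assumption).
explain_error_code() {
  case "$1" in
    api_key_scope_missing)
      echo "The key needs read:claude_tag (read) or write:claude_tag (change)." ;;
    claude_tag_writes_not_enabled)
      echo "Changes through the Claude Tag API are not enabled." ;;
    compliance_configuration_restricted)
      echo "The compliance configuration blocks storing anything new." ;;
    organization_level_scoped_api_key_required)
      echo "Use a scoped API key bound at the organization level." ;;
    *)
      # Any other code, or none, falls back to the general HTTP errors.
      echo "See the general HTTP errors." ;;
  esac
}

# Usage, with an error body saved to a hypothetical file:
#   explain_error_code "$(error_code < error.json)"
```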

## Example

```bash
# ID holds the channel's identifier, starting with slch_.
curl "https://api.anthropic.com/v1/organizations/claude_tag/slack_channels/$ID" \
    -H 'anthropic-version: 2026-10-21' \
    -H 'anthropic-beta: experimental-claude-tag-2026-10-21' \
    -H "Authorization: Bearer $ANTHROPIC_API_KEY"
```

### Response (200)

```json
{
  "id": "id",
  "created_at": "2019-12-27T18:11:19.117Z",
  "settings": {
    "enabled": true,
    "environment_id": "environment_id",
    "guest_policy": {
      "type": "allow"
    },
    "instructions": "instructions",
    "model": "model",
    "reply_mode": {
      "type": "automatic"
    }
  },
  "slack": {
    "channel_id": "C0456EFGH",
    "workspace_id": "T0123ABCD"
  },
  "sources": {
    "enabled": {
      "slack_channel_id": "slack_channel_id",
      "type": "slack_channel"
    },
    "environment_id": {
      "slack_channel_id": "slack_channel_id",
      "type": "slack_channel"
    },
    "guest_policy": {
      "slack_channel_id": "slack_channel_id",
      "type": "slack_channel"
    },
    "instructions": [
      {
        "slack_channel_id": "slack_channel_id",
        "type": "slack_channel"
      }
    ],
    "model": {
      "slack_channel_id": "slack_channel_id",
      "type": "slack_channel"
    },
    "reply_mode": {
      "slack_channel_id": "slack_channel_id",
      "type": "slack_channel"
    }
  },
  "type": "slack_channel",
  "updated_at": "2019-12-27T18:11:19.117Z"
}
```
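
Because a later `updated_at` does not prove that a setting changed, one way to find out is to compare `settings` across two responses. A minimal sketch, assuming `jq` is installed and both responses were requested with the same `include_inherited` value. The function name `settings_changed` and the file names are hypothetical.

```bash
# Hypothetical helper: settings_changed <earlier response> <later response>
# Exits 0 when settings differ, 1 when they match, 2 when jq fails on a file.
# Assumption: both files were fetched with the same include_inherited value.
settings_changed() {
  local before
  local after
  # -c prints compact output and -S sorts keys, so key order does not count as a change.
  before=$(jq -cS '.settings' "$1") || return 2
  after=$(jq -cS '.settings' "$2") || return 2
  [ "$before" != "$after" ]
}

# Usage, with hypothetical file names:
#   if settings_changed earlier.json later.json; then echo "a setting changed"; fi
```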