---
title: Get Slack Workspace
url: https://platform.claude.com/docs/en/api/beta/organization/claude_tag/slack_workspaces/retrieve
---

# Get Slack Workspace

**GET** `/v1/organizations/claude_tag/slack_workspaces/{id}`

Get one Slack workspace and its settings. By default, `settings` holds only what the workspace itself stores: a null setting is not set on the workspace and is inherited. With `include_inherited=true`, `settings` holds the values that apply in the workspace once the organization's Slack defaults are taken into account; if a settings level cannot be read, the request fails with HTTP status 503 rather than resolving against that level. Either way, `sources` names the settings level each value comes from.
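
Because a request with `include_inherited=true` can fail with 503, a client may want to try again before giving up. The following is a minimal sketch of that, not an official client: the function name `get_resolved_workspace`, the default of three attempts, the linear backoff, and the idea that a 503 may clear on retry are all assumptions. The URL and headers are the ones this page uses.

```bash
# Hypothetical helper: print a workspace with inherited settings resolved.
# Usage: get_resolved_workspace WORKSPACE_ID [MAX_ATTEMPTS]
get_resolved_workspace() {
  local id="$1"
  local max_attempts="${2:-3}"  # assumption: three attempts by default
  local attempt=1 response status

  while [ "$attempt" -le "$max_attempts" ]; do
    # -w appends the HTTP status on its own line after the body.
    response=$(curl -sS -w '\n%{http_code}' \
      "https://api.anthropic.com/v1/organizations/claude_tag/slack_workspaces/$id?include_inherited=true" \
      -H 'anthropic-version: 2026-10-21' \
      -H 'anthropic-beta: experimental-claude-tag-2026-10-21' \
      -H "Authorization: Bearer $ANTHROPIC_API_KEY") || return 1
    status=$(printf '%s\n' "$response" | tail -n 1)

    if [ "$status" = 200 ]; then
      printf '%s\n' "$response" | sed '$d'  # drop the status line
      return 0
    fi

    # Assumption: only 503 is worth retrying; stop on any other status.
    [ "$status" = 503 ] || break
    if [ "$attempt" -lt "$max_attempts" ]; then
      sleep "$attempt"  # assumption: wait 1s, then 2s, and so on
    fi
    attempt=$((attempt + 1))
  done

  echo "request failed with HTTP status $status" >&2
  return 1
}
```

The function returns a non-zero status instead of falling back to the unresolved settings, so a caller cannot mistake stored values for effective ones.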

## Path parameters

- `id: string`

  The workspace's identifier, starting with `slws_`.

## Query parameters

- `include_inherited: optional boolean`

  When `true`, `settings` holds the values that apply in the workspace once the organization's Slack defaults are taken into account, and every member of `sources` names the level its value comes from. When `false` or omitted, `settings` holds only what the workspace itself stores.
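
As a rough mental model of what `include_inherited=true` does for a workspace, the sketch below applies the two rules this page describes: for most settings the nearest level that sets a value decides, while `instructions` add up, broadest level first. It is not the server's implementation. The function names and the string `null` as a stand-in for JSON null are the sketch's own.

```bash
# Hypothetical model of "nearest level decides" for a workspace.
# Usage: resolve_setting WORKSPACE_VALUE SLACK_DEFAULT_VALUE
# Prints the chosen value and the source type it comes from.
resolve_setting() {
  if [ "$1" != null ]; then
    echo "$1 slack_workspace"
  elif [ "$2" != null ]; then
    echo "$2 slack_default"
  else
    # The built-in value is not modeled, so print only the source type.
    echo "default"
  fi
}

# Hypothetical model of additive instructions.
# Arguments are passed broadest level first; unset levels are skipped.
join_instructions() {
  local text
  for text in "$@"; do
    if [ "$text" != null ]; then
      printf '%s\n' "$text"  # lists each level's text in the order it is joined
    fi
  done
}

resolve_setting null true    # prints "true slack_default"
resolve_setting false true   # prints "false slack_workspace"
resolve_setting null null    # prints "default"
join_instructions 'Be concise.' 'Answer in French.'
```

The second call shows why null and `false` differ: `false` is a value the workspace sets, so it wins over the Slack default, while null defers to it.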

## Headers

- `"anthropic-version": optional string`

  The version of the Claude API you want to use.

  Read more about [versioning and our version history](https://platform.claude.com/docs/en/api/versioning?sdk=http).

- `"anthropic-beta": optional array of AnthropicBeta`

  This endpoint is in beta: requests must send `experimental-claude-tag-2026-10-21` in this header.

  - `string`

  - `"computer-use-2024-10-22"`

  - `"computer-use-2025-01-24"`

  - `"output-128k-2025-02-19"`

  - `"mcp-client-2025-04-04"`

  - `"mcp-client-2025-11-20"`

  - `"dev-full-thinking-2025-05-14"`

  - `"interleaved-thinking-2025-05-14"`

  - `"code-execution-2025-05-22"`

  - `"context-1m-2025-08-07"`

  - `"context-management-2025-06-27"`

  - `"model-context-window-exceeded-2025-08-26"`

  - `"fast-mode-2026-02-01"`

  - `"output-300k-2026-03-24"`

  - `"user-profiles-2026-03-24"`

  - `"user-profiles-2026-08-18"`

  - `"user-profiles-2026-09-04"`

  - `"advisor-tool-2026-03-01"`

  - `"managed-agents-2026-04-01"`

  - `"dreaming-2026-04-21"`

  - `"thinking-token-count-2026-05-13"`

  - `"server-side-fallback-2026-06-01"`

  - `"server-side-fallback-2026-07-01"`

  - `"fallback-credit-2026-06-01"`

  - `"fallback-credit-2026-07-01"`

  - `"agent-memory-2026-07-22"`

  - `"mid-conversation-tool-changes-2026-07-01"`

  - `"compact-2026-01-12"`

  - `"computer-use-2025-11-24"`

  - `"mcp-tunnels-2026-06-22"`

  - `"structured-outputs-2025-11-13"`

  - `"task-budgets-2026-03-13"`

  - `"thinking-display-updates-2026-08-18"`

  - `"mid-conversation-output-config-2026-07-01"`

  - `"thinking-binding-controls-2026-08-01"`

  - `"mid-conversation-system-clear-at-2026-08-21"`

  - `"compact-2026-09-04"`

  - `"inline-tools-2026-09-15"`

  - `"mcp-client-2026-09-15"`

  - `"ce-plugins-2026-09-01"`

  - `"spend-limit-reads-2026-09-26"`

  - `"telemetry-destinations-2026-08-11"`

  - `"webhooks-2026-10-07"`

  - `"admin-user-sign-out-2026-10-08"`

  - `"message-threads-2026-08-12"`

  - `"analytics-usage-cost-2026-08-24"`

  - `"experimental-claude-tag-2026-10-21"`

  - `"admin-ip-allowlist-2026-10-22"`

  - `"ce-claude-code-managed-settings-2026-10-06"`

  - `"ce-connectors-2026-09-16"`

  - `"ce-project-tags-2026-10-09"`

  - `"efs-2026-10-01"`

  - `"google-managed-data-controls-2026-09-01"`

  - `"mcp-client-2026-11-21"`

  - `"platform-efs-attestation-2026-11-05"`

  - `"resumption-2026-10-08"`

  - `"thinking-display-titles-2026-12-01"`

  - `"user-profiles-billing-2026-10-01"`
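
Since `anthropic-beta` takes an array but this endpoint always needs one specific value, a script can build the header so that value is never left out. This is a minimal sketch: the function name `beta_header` is hypothetical, and it assumes several beta names are sent as one comma-separated header value.

```bash
# Hypothetical helper: print an anthropic-beta header that always
# starts with the beta this endpoint requires.
beta_header() {
  local required=experimental-claude-tag-2026-10-21
  local value="$required" beta
  for beta in "$@"; do
    # Skip the required beta so it is not listed twice.
    if [ "$beta" != "$required" ]; then
      value="$value,$beta"  # assumption: comma-separated values
    fi
  done
  printf 'anthropic-beta: %s\n' "$value"
}

beta_header  # prints "anthropic-beta: experimental-claude-tag-2026-10-21"
```

The output can be passed straight to curl as `-H "$(beta_header)"`.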

## Returns

- `BetaClaudeTagSlackWorkspace object`

  A Slack workspace the organization has connected, either directly or through its Slack Enterprise Grid. It carries the settings the workspace stores or, with `include_inherited`, the settings that apply in it.

  - `type: "slack_workspace"`

  - `id: string`

    The workspace's identifier, starting with `slws_`. It does not change while the workspace stays set up. A workspace that is removed and set up again gets a new identifier, and the old one keeps returning 404; look the workspace up by its Slack identifier to find the new one.

  - `created_at: string`

    Time the workspace was set up, regardless of how it was set up. It stays the same for as long as `id` does.

    format: date-time

  - `settings: BetaClaudeTagSettings`

    What the workspace itself stores or, with `include_inherited`, what applies in it. `sources` names the settings level each value comes from.

    - `enabled: boolean or null`

      Whether Claude is on. The nearest settings level that sets it decides.

    - `environment_id: string or null`

      The environment Claude's sessions run in, starting with `env_`, or the identifier of a self-hosted runner pool, starting with `ccpool_`. The nearest settings level that sets it decides.

    - `guest_policy: BetaClaudeTagGuestPolicy or null`

      What Claude does in a channel while a Slack guest is in it. The nearest settings level that sets it decides.

      - `BetaClaudeTagGuestPolicyAllow object`

        Claude answers in the channel.

        - `type: "allow"`

      - `BetaClaudeTagGuestPolicyRestrict object`

        Claude does not answer in the channel.

        - `type: "restrict"`

      - `BetaClaudeTagGuestPolicyChannelOnly object`

        Claude answers with only the Bundles attached to the channel itself.

        - `type: "channel_only"`

    - `instructions: string or null`

      Instructions for Claude. Instructions add up: the text from every settings level that sets them is joined, broadest level first.

    - `model: string or null`

      The model Claude uses: a model identifier or the name of a model line. The nearest settings level that sets it decides. When none does, Claude uses the product's default model.

    - `reply_mode: BetaClaudeTagReplyMode or null`

      How Claude takes part in a channel. Only a channel stores a reply mode, and no settings level passes one on, so it is always null on a workspace. Null on a channel means the channel does not store one yet: Claude then follows the reply mode chosen in Slack, or `automatic` if none was chosen. A stored reply mode can be changed but never cleared.

      - `BetaClaudeTagReplyModeAutomatic object`

        Claude reads along and joins in when it can help, and pauses on its own in quiet or busy channels.

        - `type: "automatic"`

      - `BetaClaudeTagReplyModeMentionOnly object`

        Claude replies only when it is @-mentioned.

        - `type: "mention_only"`

      - `BetaClaudeTagReplyModeAlwaysAwake object`

        Like `automatic`, but Claude never pauses on its own. Available where it is enabled for the channel.

        - `type: "always_awake"`

      - `BetaClaudeTagReplyModeThread object`

        Every new top-level message in the channel gets its own reply from Claude, in a thread under it. Available where it is enabled for the channel, and only once Claude has been used in the channel.

        - `type: "thread"`

  - `slack: BetaClaudeTagSlackWorkspaceIdentifiers`

    Slack's own identifier for the workspace.

    - `workspace_id: string`

      Slack's identifier for the workspace, starting with `T`, such as `T0123ABCD`.

  - `sources: BetaClaudeTagSettingSources`

    For each setting, the settings level its value in `settings` comes from.

    - `enabled: BetaClaudeTagSettingSource or null`

      The settings level `enabled` comes from.

      - `BetaClaudeTagSlackChannelSettingSource object`

        The value comes from the addressed Slack channel itself.

        - `type: "slack_channel"`

        - `slack_channel_id: string`

          The channel's identifier, starting with `slch_`.

      - `BetaClaudeTagSlackWorkspaceSettingSource object`

        The value comes from a Slack workspace of the organization.

        - `type: "slack_workspace"`

        - `slack_workspace_id: string`

          The workspace's identifier, starting with `slws_`.

      - `BetaClaudeTagSlackParentChannelSettingSource object`

        The value comes from the channel that a code channel was started from. A parent channel contributes `instructions` and `environment_id` only.

        - `type: "slack_parent_channel"`

        - `slack_channel_id: string`

          The parent channel's identifier, starting with `slch_`.

      - `BetaClaudeTagSlackDefaultSettingSource object`

        The value comes from the organization's Slack defaults, which have no identifier.

        - `type: "slack_default"`

      - `BetaClaudeTagDefaultSettingSource object`

        No settings level sets a value, and the built-in default applies.

        - `type: "default"`

      - `BetaClaudeTagSlackGridChannelSettingSource object`

        The value comes from the addressed channel as it is set up under another workspace of its Enterprise Grid. A channel shared across the Grid keeps the same Slack channel identifier in every workspace that sees it.

        - `type: "slack_grid_channel"`

        - `slack: BetaClaudeTagSlackChannelIdentifiers`

          Slack's own identifiers for the channel under that other workspace.

          - `channel_id: string`

            Slack's identifier for the channel, starting with `C` or `G`, such as `C0456EFGH`.

            minLength: 2, maxLength: 32

          - `workspace_id: string`

            Slack's identifier for the workspace the channel is in, starting with `T`, such as `T0123ABCD`.

            minLength: 2, maxLength: 32

    - `environment_id: BetaClaudeTagSettingSource or null`

      The settings level `environment_id` comes from.

    - `guest_policy: BetaClaudeTagSettingSource or null`

      The settings level `guest_policy` comes from.

    - `instructions: array of BetaClaudeTagSettingSource`

      Every settings level that contributes text to `instructions`, broadest first, in the order their text is joined. Empty when none does.

      - `BetaClaudeTagSlackChannelSettingSource object`

        The value comes from the addressed Slack channel itself.

      - `BetaClaudeTagSlackWorkspaceSettingSource object`

        The value comes from a Slack workspace of the organization.

      - `BetaClaudeTagSlackParentChannelSettingSource object`

        The value comes from the channel that a code channel was started from. A parent channel contributes `instructions` and `environment_id` only.

      - `BetaClaudeTagSlackDefaultSettingSource object`

        The value comes from the organization's Slack defaults, which have no identifier.

      - `BetaClaudeTagDefaultSettingSource object`

        No settings level sets a value, and the built-in default applies.

      - `BetaClaudeTagSlackGridChannelSettingSource object`

        The value comes from the addressed channel as it is set up under another workspace of its Enterprise Grid. A channel shared across the Grid keeps the same Slack channel identifier in every workspace that sees it.

    - `model: BetaClaudeTagSettingSource or null`

      The settings level `model` comes from.

    - `reply_mode: BetaClaudeTagSettingSource or null`

      The settings level `reply_mode` comes from: the channel, when it stores one. With `include_inherited=true` and no stored mode, it is `default`.

  - `updated_at: string`

    Time Claude Tag's record of the workspace last changed. It advances on every change to a setting, and can also advance when data that no response includes changes. A later value therefore means the workspace should be read again, not that a setting changed. Attaching or detaching a Bundle does not by itself advance it.

    format: date-time
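
Because a new `updated_at` does not prove that a setting changed, a client that tracks changes may need to compare `settings` as well. The sketch below shows one way to do that. The function name `classify_change`, its three labels, and the sample values are hypothetical, and it assumes both reads were made without `include_inherited` and that `settings` was serialized the same way each time.

```bash
# Hypothetical helper: classify the difference between two reads.
# Usage: classify_change OLD_UPDATED NEW_UPDATED OLD_SETTINGS NEW_SETTINGS
classify_change() {
  if [ "$1" = "$2" ]; then
    echo unchanged          # every setting change moves updated_at
  elif [ "$3" = "$4" ]; then
    echo record_only        # timestamp moved, stored settings did not
  else
    echo settings_changed   # timestamp moved and settings differ
  fi
}

# Hypothetical timestamps and settings.
classify_change 2026-01-01T00:00:00Z 2026-01-02T00:00:00Z \
  '{"enabled":true}' '{"enabled":true}'   # prints "record_only"
```

With jq installed, `jq -r .updated_at` and `jq -cS .settings` produce suitable arguments; `-S` sorts the keys so that key order cannot cause a false difference.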

## Errors

Any method can also return the general [HTTP errors](https://platform.claude.com/docs/en/api/errors?sdk=http).

Each code below is the value of `error.details.error_code` in the response body.

- `api_key_scope_missing` (HTTP status 403)

  The API key lacks the scope the request needs: `read:claude_tag` for a read, `write:claude_tag` for a change.

- `claude_tag_writes_not_enabled` (HTTP status 403)

  Changes through the Claude Tag API are not enabled for the organization.

- `compliance_configuration_restricted` (HTTP status 403)

  The organization's compliance configuration does not let Claude Tag store anything new.

- `organization_level_scoped_api_key_required` (HTTP status 403)

  The credential is not a scoped API key bound at the organization level.
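
All four codes share HTTP status 403, so a client has to branch on `error.details.error_code` to tell them apart. A minimal sketch, in which the function name `explain_error` and the message wording are assumptions based on the descriptions above:

```bash
# Hypothetical helper: map an error_code to a short explanation.
explain_error() {
  case "$1" in
    api_key_scope_missing)
      echo 'key lacks a required scope (read:claude_tag for reads)' ;;
    claude_tag_writes_not_enabled)
      echo 'Claude Tag API changes are not enabled for the organization' ;;
    compliance_configuration_restricted)
      echo 'compliance configuration blocks storing new data' ;;
    organization_level_scoped_api_key_required)
      echo 'use a scoped API key bound at the organization level' ;;
    *)
      # Missing or unlisted code: treat it as a general HTTP error.
      echo 'see the general HTTP errors' ;;
  esac
}

explain_error api_key_scope_missing
```

With jq installed and the body saved to a hypothetical `response.json`, the code can be read with `jq -r '.error.details.error_code // empty' response.json`.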

## Example

```bash
# ID holds the workspace's identifier, starting with slws_.
curl "https://api.anthropic.com/v1/organizations/claude_tag/slack_workspaces/$ID" \
    -H 'anthropic-version: 2026-10-21' \
    -H 'anthropic-beta: experimental-claude-tag-2026-10-21' \
    -H "Authorization: Bearer $ANTHROPIC_API_KEY"
```

### Response (200)

```json
{
  "id": "id",
  "created_at": "2019-12-27T18:11:19.117Z",
  "settings": {
    "enabled": true,
    "environment_id": "environment_id",
    "guest_policy": {
      "type": "allow"
    },
    "instructions": "instructions",
    "model": "model",
    "reply_mode": {
      "type": "automatic"
    }
  },
  "slack": {
    "workspace_id": "workspace_id"
  },
  "sources": {
    "enabled": {
      "slack_channel_id": "slack_channel_id",
      "type": "slack_channel"
    },
    "environment_id": {
      "slack_channel_id": "slack_channel_id",
      "type": "slack_channel"
    },
    "guest_policy": {
      "slack_channel_id": "slack_channel_id",
      "type": "slack_channel"
    },
    "instructions": [
      {
        "slack_channel_id": "slack_channel_id",
        "type": "slack_channel"
      }
    ],
    "model": {
      "slack_channel_id": "slack_channel_id",
      "type": "slack_channel"
    },
    "reply_mode": {
      "slack_channel_id": "slack_channel_id",
      "type": "slack_channel"
    }
  },
  "type": "slack_workspace",
  "updated_at": "2019-12-27T18:11:19.117Z"
}
```
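
The members of `sources` do not share one shape: `instructions` is an array, while the others are a single object or null. The sketch below normalizes them to print one line per setting. It assumes jq is installed; the function name `list_sources` and the labels `unset` and `none` are hypothetical.

```bash
# Hypothetical helper: read a workspace response on stdin and print
# the source type(s) behind each setting.
list_sources() {
  jq -r '
    .sources
    | to_entries[]
    | .key as $name
    # Wrap and flatten so an object, null, or array all become a list.
    | ([.value] | flatten | map(.type // "unset")) as $levels
    # An empty list can only come from an empty instructions array.
    | "\($name): \(if $levels == [] then "none" else ($levels | join(" + ")) end)"
  '
}
```

Piping the curl output into `list_sources` lists the `instructions` levels broadest first, in the order the API returns them.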