---
title: Get Spend Limit
url: https://platform.claude.com/docs/en/api/beta/organization/spend_limits/retrieve
---

# Get Spend Limit

**GET** `/v1/organizations/spend_limits/{spend_limit_id}`

Retrieve a spend limit by ID.

## Path parameters

- `spend_limit_id: string`

  Tagged ID of the spend limit to retrieve (`spl_...`).
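
A minimal sketch of building the request URL, assuming the path takes the same `spl_...` tagged ID that the response returns as `id`. The prefix check catches a common mix-up, such as passing a `slir_...` increase request ID. The helper `spend_limit_url` and the ID `spl_example` are hypothetical.

```bash
# Hypothetical helper: print the request URL for a spend limit ID.
# Assumption: valid IDs start with "spl_", like the response's "id" field.
spend_limit_url() {
  case "$1" in
    spl_?*) printf 'https://api.anthropic.com/v1/organizations/spend_limits/%s\n' "$1" ;;
    *) echo "not a spend limit ID: $1" >&2; return 1 ;;
  esac
}

spend_limit_url "spl_example"  # hypothetical ID
```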

## Headers

- `"anthropic-version": optional string`

  The version of the Claude API you want to use.

  Read more about [versioning and our version history](https://platform.claude.com/docs/en/api/versioning?sdk=http).

## Returns

- `BetaSpendLimit object`

  A configured spend limit: a cap on metered spend for one scope and period.

  - `type: "spend_limit"`

    Object type. Always `spend_limit`.

    default: spend_limit

  - `id: string`

    Unique tagged ID of the spend limit (`spl_...`).

  - `amount: string or null`

    Limit amount as a non-negative integer decimal string in the minor unit of `currency` (cents for USD): `"50000"` is $500.00. `null` means no numeric cap is configured at this scope; see the effective report for whether a limit applies.

  - `auto_raise: BetaSpendLimitAutoRaise or null`

    Read-only. The automatic raise on this limit, or `null` if it has none. Only a Claude Enterprise member's per-user limit can have one. The raise is set when the member's spend-limit increase request is approved automatically, and Anthropic reverts the limit some time after the raise's `expires_at`.

    Setting the limit to a different amount before the revert, through this API or in claude.ai, ends the raise permanently: this field becomes `null` and the limit is not reverted, even if a later write sets the raised amount again. Setting the same amount leaves the raise in place, and the limit still reverts. An automatic approval in a later period can start a new raise on the same limit.

    - `expires_at: string`

      RFC 3339 datetime at which the raise expires: the start of the limit's next period. The limit keeps the raised amount until Anthropic reverts it some time later, so this can be in the past.

      format: date-time

    - `reverts_to: BetaSpendLimitAutoRaiseRevertsTo`

      What the revert does: restore the member's earlier per-user amount, or remove this limit so an inherited one applies again.

      - `BetaSpendLimitAutoRaiseRevertsToAmount object`

        The member had a per-user limit before the raise. The revert restores this amount.

        - `type: "amount"`

          Always `amount` for this variant.

          default: amount

        - `amount: string`

          The per-user limit the member had before the raise, as a non-negative integer decimal string in the minor unit of the limit's `currency`.

      - `BetaSpendLimitAutoRaiseRevertsToInherited object`

        The member had no per-user limit for this period before the raise. The revert removes this limit, and any inherited limit applies again.

        - `type: "inherited"`

          Always `inherited` for this variant.

          default: inherited

    - `spend_limit_increase_request_id: string`

      Tagged ID (`slir_...`) of the spend-limit increase request whose automatic approval set this limit.

  - `created_at: string`

    RFC 3339 datetime at which the spend limit was created.

    format: date-time

  - `currency: string`

    ISO 4217 code of the organization's billing currency; the unit for `amount`.

  - `is_enabled: boolean`

    Read-only. For an `organization` limit, `false` when extra usage is switched off for this organization; `amount` is kept and applies again when extra usage is switched back on. Always `true` for other limits.

  - `period: BetaSpendLimitPeriod`

    Length of the window after which the limit resets. `amount` caps spend within each period.

    - `"daily"`

    - `"monthly"`

    - `"weekly"`

  - `scope: BetaSpendLimitUserScope or BetaSpendLimitSeatTierScope or BetaSpendLimitRBACGroupScope or 4 more`

    What the limit applies to. A tagged union on `type`; each variant carries the identifier for its scope, except `organization` and `usage_tier`, which carry only `type`.

    - `BetaSpendLimitUserScope object`

      Scope selecting a single member of the organization.

      - `type: "user"`

        Scope type. Always `user` for this scope.

        default: user

      - `user_id: string`

        Tagged ID of the member the spend limit applies to.

    - `BetaSpendLimitSeatTierScope object`

      - `type: "seat_tier"`

        default: seat_tier

      - `seat_tier: string`

    - `BetaSpendLimitRBACGroupScope object`

      - `type: "rbac_group"`

        default: rbac_group

      - `rbac_group_id: string`

    - `BetaSpendLimitOrganizationServiceScope object`

      - `type: "organization_service"`

        default: organization_service

      - `service: string`

    - `BetaSpendLimitOrganizationScope object`

      - `type: "organization"`

        default: organization

    - `BetaSpendLimitWorkspaceScope object`

      Scope selecting one workspace of a Claude Console organization.

      - `type: "workspace"`

        Scope type. Always `workspace` for this scope.

        default: workspace

      - `workspace_id: string`

        Tagged ID of the workspace the spend limit applies to.

    - `BetaSpendLimitUsageTierScope object`

      Scope of the monthly spend cap Anthropic sets for a Claude Console organization from its usage tier, or a higher cap Anthropic granted the organization. Read-only; its `created_at` and `updated_at` are the organization's creation time, so `amount` can change while `updated_at` stays the same.

      - `type: "usage_tier"`

        Scope type. Always `usage_tier` for this scope.

        default: usage_tier

  - `updated_at: string`

    RFC 3339 datetime at which the spend limit was last modified.

    format: date-time
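
Two of the fields above need care when read: `amount` is a nullable string in minor units, and `scope` stores its identifier under a different key for each `type`. The sketch below shows one way to handle both. The helpers `format_amount` and `scope_id_field` are hypothetical, and it assumes a JSON `null` arrives as the literal word `null` and that amounts have no leading zeros.

```bash
# Hypothetical helper: format_amount AMOUNT CURRENCY
# Assumptions: JSON null is passed as the word "null"; no leading zeros.
format_amount() {
  if [ "$1" = null ]; then
    echo "no numeric cap at this scope"
    return 0
  fi
  case "$2" in
    # USD amounts are in cents: split into dollars and cents.
    USD) printf '%d.%02d USD\n' $(($1 / 100)) $(($1 % 100)) ;;
    # Other currencies can use a different minor unit, so print the raw value.
    *) printf '%s minor units of %s\n' "$1" "$2" ;;
  esac
}

# Hypothetical helper: scope_id_field SCOPE_TYPE
# Prints the key that holds the scope's identifier, or "-" if there is none.
scope_id_field() {
  case "$1" in
    user) echo user_id ;;
    seat_tier) echo seat_tier ;;
    rbac_group) echo rbac_group_id ;;
    organization_service) echo service ;;
    workspace) echo workspace_id ;;
    organization | usage_tier) echo - ;;
    *) echo "unknown scope type: $1" >&2; return 1 ;;
  esac
}

format_amount 50000 USD   # prints: 500.00 USD
format_amount null USD    # prints: no numeric cap at this scope
scope_id_field workspace  # prints: workspace_id
```

If `jq` is available, `jq -r '.amount'` prints `null` for a JSON null, which matches the convention `format_amount` assumes.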

## Errors

Any method can also return the general [HTTP errors](https://platform.claude.com/docs/en/api/errors?sdk=http).

Each code below is the value of `error.details.error_code` in the response body.

- `spend_limits_admin_api_writes_not_enabled` (HTTP status 403)

  The organization cannot retrieve, set or delete spend limits with an Admin API credential.
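
A minimal sketch of telling this error apart from the general HTTP errors by reading `error.details.error_code`. The helper `explain_failure` and its messages are hypothetical, and the sample body is trimmed to the one field named above; a real error body likely carries more.

```bash
# Hypothetical helper: explain_failure HTTP_STATUS RESPONSE_BODY
explain_failure() {
  # Simplification: pull the "error_code" string with sed instead of a JSON parser.
  code=$(printf '%s\n' "$2" |
    sed -n 's/.*"error_code"[[:space:]]*:[[:space:]]*"\([^"]*\)".*/\1/p')
  case "$1:$code" in
    403:spend_limits_admin_api_writes_not_enabled)
      echo "Admin API credential cannot access spend limits" ;;
    *)
      echo "general HTTP error $1" ;;
  esac
}

# Assumed, trimmed sample body.
sample='{"error":{"details":{"error_code":"spend_limits_admin_api_writes_not_enabled"}}}'
explain_failure 403 "$sample"  # prints: Admin API credential cannot access spend limits
```

With `jq` available, `jq -r '.error.details.error_code // empty'` is a sturdier way to read the code than `sed`.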

## Example

```bash
# Set SPEND_LIMIT_ID (spl_...) and ANTHROPIC_API_KEY before running.
curl "https://api.anthropic.com/v1/organizations/spend_limits/$SPEND_LIMIT_ID" \
    -H 'anthropic-version: 2026-10-21' \
    -H "Authorization: Bearer $ANTHROPIC_API_KEY"
```
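
By default `curl` exits with status 0 even when the server returns an HTTP error such as 403. For scripts, one possible wrapper around the same request checks the status code before trusting the body. The function name `get_spend_limit` and its exit codes are hypothetical.

```bash
# Hypothetical wrapper: get_spend_limit SPEND_LIMIT_ID
# Prints the body on HTTP 200. Returns 1 on any other status, 2 if curl itself fails.
get_spend_limit() {
  # -w appends the HTTP status code as the last line of output.
  response=$(curl -sS -w '\n%{http_code}' \
    "https://api.anthropic.com/v1/organizations/spend_limits/$1" \
    -H 'anthropic-version: 2026-10-21' \
    -H "Authorization: Bearer $ANTHROPIC_API_KEY") || return 2
  http_status=$(printf '%s\n' "$response" | tail -n 1)
  body=$(printf '%s\n' "$response" | sed '$d')  # everything except the last line
  if [ "$http_status" = 200 ]; then
    printf '%s\n' "$body"
  else
    printf 'HTTP %s: %s\n' "$http_status" "$body" >&2
    return 1
  fi
}
```

Call it as `get_spend_limit "$SPEND_LIMIT_ID"`. Keeping the body on failure preserves `error.details.error_code` for diagnosis.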

### Response (200)

```json
{
  "id": "id",
  "amount": "50000",
  "auto_raise": {
    "expires_at": "2019-12-27T18:11:19.117Z",
    "reverts_to": {
      "amount": "50000",
      "type": "amount"
    },
    "spend_limit_increase_request_id": "spend_limit_increase_request_id"
  },
  "created_at": "2019-12-27T18:11:19.117Z",
  "currency": "USD",
  "is_enabled": true,
  "period": "daily",
  "scope": {
    "type": "user",
    "user_id": "user_01WxYzAbCdEfGhJkMnPqRsTu"
  },
  "type": "spend_limit",
  "updated_at": "2019-12-27T18:11:19.117Z"
}
```