---
title: Get Spend Limit Increase Request
url: https://platform.claude.com/docs/en/api/beta/organization/spend_limits/increase_requests/retrieve
---

# Get Spend Limit Increase Request

**GET** `/v1/organizations/spend_limit_increase_requests/{spend_limit_increase_request_id}`

Retrieve a spend limit increase request.

While the request's `status` is `pending`, the response includes a live
`spend_summary` for the requester, reported for the request's `period`.
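
As a minimal sketch of reading that summary, the hypothetical helper `pending_spend` takes a response body on stdin and prints the spend only for pending requests. It assumes `jq` is installed, and the output format is illustrative.

```bash
# Hypothetical helper (not part of the API). Assumes jq is installed.
# Reads one response body on stdin and prints a single summary line.
pending_spend() {
  jq -r '
    # spend_summary is nullable, so check it as well as the status.
    if .status == "pending" and .spend_summary != null then
      .spend_summary
      # A null amount means no limit applies for this period.
      | "\(.period): spent \(.period_to_date_spend) of \(.amount // "no limit") (\(.currency) minor units)"
    else
      "request is \(.status)"
    end'
}
```

Pipe the output of the `curl` call for this endpoint into `pending_spend` to use it.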

## Path parameters

- `spend_limit_increase_request_id: string`

  Tagged ID (`slir_...`) of the spend limit increase request.
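
One possible way to catch a wrong ID type before calling the API is to check its prefix while building the URL. This sketch assumes every request ID starts with `slir_`, the prefix documented for `auto_raise.spend_limit_increase_request_id`. The helper name `request_url` and the sample ID are hypothetical.

```bash
# Hypothetical helper: prints the endpoint URL for a request ID.
# Assumption: request IDs always carry the "slir_" prefix.
request_url() {
  case "$1" in
    slir_?*)
      printf 'https://api.anthropic.com/v1/organizations/spend_limit_increase_requests/%s\n' "$1"
      ;;
    *)
      # Reject anything else, such as a user ID passed by mistake.
      echo "unexpected request ID: $1" >&2
      return 1
      ;;
  esac
}

request_url slir_example  # hypothetical ID
```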

## Headers

- `"anthropic-version": optional string`

  The version of the Claude API you want to use.

  Read more in the [versioning and version history documentation](https://platform.claude.com/docs/en/api/versioning?sdk=http).

## Returns

- `BetaSpendLimitIncreaseRequest object`

  - `type: "spend_limit_increase_request"`

    default: spend_limit_increase_request

  - `id: string`

  - `actor: BetaSpendLimitIncreaseRequestActor`

    Who submitted the increase request.

    - `BetaSpendLimitUserActor object`

      A user within the organization. `name` and `email_address` are
      null when the underlying account is unavailable or has been deleted;
      `deleted` is true only for deleted accounts.

      - `type: "user_actor"`

        Actor type. Always `user_actor`.

        default: user_actor

      - `deleted: boolean`

        True only when the underlying account has been deleted.

        default: false

      - `email_address: string or null`

        The user's email address. Null when the account is unavailable or has been deleted.

      - `name: string or null`

        The user's current display name. Null when the account is unavailable, has been deleted, or has no name set.

      - `user_id: string`

        Tagged ID of the user.

    - `BetaSpendLimitScopedAPIKeyActor object`

      A scoped Admin API key acting on behalf of the organization.

      - `type: "scoped_api_key_actor"`

        default: scoped_api_key_actor

      - `scoped_api_key_id: string`

  - `created_at: string`

    format: date-time

  - `period: BetaSpendLimitPeriod`

    - `"daily"`

    - `"monthly"`

    - `"weekly"`

  - `resolution: BetaSpendLimitIncreaseRequestResolution or null`

    How the request was resolved, or `null` while it is pending.

    - `BetaSpendLimitIncreaseRequestDecisionResolution object`

      The request was resolved by something other than automatic approval: an
      approve or deny call to this API, an admin's action in claude.ai, or an
      action by Anthropic.

      - `type: "decision"`

        Always `decision` for this variant.

        default: decision

    - `BetaSpendLimitIncreaseRequestAutoApprovalResolution object`

      The request was approved automatically under the organization's
      auto-approval setting. The member's per-user limit for the request's
      `period` was raised by a fixed amount for the rest of that period. While
      the raise is in place, that limit's `auto_raise` field says when it
      expires.

      - `type: "auto_approval"`

        Always `auto_approval` for this variant.

        default: auto_approval

      - `amount: string`

        The per-user limit the approval set, as a non-negative integer decimal string in the minor unit of `currency`.

      - `currency: string`

        ISO 4217 code of the currency of `amount` and `increase_amount`.

      - `increase_amount: string`

        The amount the approval added to the limit that blocked the member, as a non-negative integer decimal string in the minor unit of `currency`.

  - `resolved_at: string or null`

    format: date-time

  - `resolved_by: BetaSpendLimitIncreaseRequestResolvedBy or null`

    Who approved or denied the increase request.

    - `BetaSpendLimitUserActor object`

      A user within the organization. `name` and `email_address` are
      null when the underlying account is unavailable or has been deleted;
      `deleted` is true only for deleted accounts.

    - `BetaSpendLimitScopedAPIKeyActor object`

      A scoped Admin API key acting on behalf of the organization.

  - `spend_summary: BetaSpendSummary or null`

    Per-member effective-limit report row (`GET /spend_limits/effective`).

    - `actor: BetaSpendLimitUserActor or BetaSpendLimitScopedAPIKeyActor`

      - `BetaSpendLimitUserActor object`

        A user within the organization. `name` and `email_address` are
        null when the underlying account is unavailable or has been deleted;
        `deleted` is true only for deleted accounts.

      - `BetaSpendLimitScopedAPIKeyActor object`

        A scoped Admin API key acting on behalf of the organization.

    - `amount: string or null`

      Effective limit amount as a non-negative integer decimal string in the minor unit of `currency` (cents for USD). `null` means no limit applies for this row's `period`. Each period resolves independently, so a limit on another period may still cap this member.

    - `auto_raise: BetaSpendLimitAutoRaise or null`

      The `auto_raise` of the limit identified by `spend_limit_id`. `null` unless `source` is the member's own per-user limit (type `user`) and that limit has an automatic raise.

      - `expires_at: string`

        RFC 3339 datetime at which the raise expires: the start of the limit's next period. The limit keeps the raised amount until Anthropic reverts it some time after that, so this timestamp can be in the past.

        format: date-time

      - `reverts_to: BetaSpendLimitAutoRaiseRevertsTo`

        What the revert does: restore the member's earlier per-user amount, or remove this limit so an inherited one applies again.

        - `BetaSpendLimitAutoRaiseRevertsToAmount object`

          The member had a per-user limit before the raise. The revert restores
          this amount.

          - `type: "amount"`

            Always `amount` for this variant.

            default: amount

          - `amount: string`

            The per-user limit the member had before the raise, as a non-negative integer decimal string in the minor unit of the limit's `currency`.

        - `BetaSpendLimitAutoRaiseRevertsToInherited object`

          The member had no per-user limit for this period before the raise. The
          revert removes this limit, and any inherited limit applies again.

          - `type: "inherited"`

            Always `inherited` for this variant.

            default: inherited

      - `spend_limit_increase_request_id: string`

        Tagged ID (`slir_...`) of the spend limit increase request whose automatic approval set this limit.

    - `currency: string`

      ISO 4217 code of the organization's billing currency; the unit for `amount` and `period_to_date_spend`.

    - `period: BetaSpendLimitPeriod`

      Period this row's effective limit and spend are reported for.

    - `period_to_date_spend: string`

      The member's spend so far in the current period, as a non-negative decimal string in the minor unit of `currency` (cents for USD). May carry fractional minor units up to three decimal places (e.g. `"12050.5"`), because metered usage is not rounded to whole cents. Reads as `"0"` when the spend reading is temporarily unavailable.

    - `scope: BetaSpendLimitUserScope or BetaSpendLimitSeatTierScope or BetaSpendLimitRBACGroupScope or 4 more`

      - `BetaSpendLimitUserScope object`

        Scope selecting a single member of the organization.

        - `type: "user"`

          Scope type. Always `user` for this scope.

          default: user

        - `user_id: string`

          Tagged ID of the member the spend limit applies to.

      - `BetaSpendLimitSeatTierScope object`

        - `type: "seat_tier"`

          default: seat_tier

        - `seat_tier: string`

      - `BetaSpendLimitRBACGroupScope object`

        - `type: "rbac_group"`

          default: rbac_group

        - `rbac_group_id: string`

      - `BetaSpendLimitOrganizationServiceScope object`

        - `type: "organization_service"`

          default: organization_service

        - `service: string`

      - `BetaSpendLimitOrganizationScope object`

        - `type: "organization"`

          default: organization

      - `BetaSpendLimitWorkspaceScope object`

        Scope selecting one workspace of a Claude Console organization.

        - `type: "workspace"`

          Scope type. Always `workspace` for this scope.

          default: workspace

        - `workspace_id: string`

          Tagged ID of the workspace the spend limit applies to.

      - `BetaSpendLimitUsageTierScope object`

        Scope of the monthly spend cap Anthropic sets for a Claude Console
        organization based on its usage tier, or of a higher cap Anthropic granted
        the organization. Read-only. The cap's `created_at` and `updated_at` are the
        organization's creation time, so `amount` can change while `updated_at` stays
        the same.

        - `type: "usage_tier"`

          Scope type. Always `usage_tier` for this scope.

          default: usage_tier

    - `source: BetaSpendLimitUserScope or BetaSpendLimitSeatTierScope or BetaSpendLimitRBACGroupScope or 4 more`

      - `BetaSpendLimitUserScope object`

        Scope selecting a single member of the organization.

      - `BetaSpendLimitSeatTierScope object`

      - `BetaSpendLimitRBACGroupScope object`

      - `BetaSpendLimitOrganizationServiceScope object`

      - `BetaSpendLimitOrganizationScope object`

      - `BetaSpendLimitWorkspaceScope object`

        Scope selecting one workspace of a Claude Console organization.

      - `BetaSpendLimitUsageTierScope object`

        Scope of the monthly spend cap Anthropic sets for a Claude Console
        organization based on its usage tier, or of a higher cap Anthropic granted
        the organization. Read-only. The cap's `created_at` and `updated_at` are the
        organization's creation time, so `amount` can change while `updated_at` stays
        the same.

    - `spend_limit_id: string`

  - `status: BetaSpendLimitIncreaseRequestStatus`

    - `"approved"`

    - `"denied"`

    - `"pending"`
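
The `actor`, `resolved_by`, `resolution`, and `reverts_to` fields are unions whose variants differ by their `type` value. A minimal sketch of branching on them follows, assuming `jq` is installed. The helper names `describe_request` and `describe_auto_raise` and their output strings are hypothetical.

```bash
# Hypothetical helpers (not part of the API). Assume jq is installed.
# Each reads one response body on stdin.

# Prints who submitted or resolved the request, and how.
describe_request() {
  jq -r '
    # name and email_address can be null, so fall back to user_id.
    def actor_label:
      if . == null then "unknown actor"
      elif .type == "user_actor" then (.name // .email_address // .user_id)
      else .scoped_api_key_id end;

    # resolution is null while the request is pending.
    if .resolution == null then
      "pending, submitted by \(.actor | actor_label)"
    elif .resolution.type == "auto_approval" then
      .resolution
      | "auto-approved: +\(.increase_amount) to \(.amount) (\(.currency) minor units)"
    else
      "\(.status) by \(.resolved_by | actor_label)"
    end'
}

# Prints what the revert of an automatic raise will do, if one is reported.
describe_auto_raise() {
  jq -r '
    # Evaluates to null when either spend_summary or auto_raise is null.
    .spend_summary.auto_raise
    | if . == null then "no automatic raise reported"
      elif .reverts_to.type == "amount" then
        "expires \(.expires_at), reverts to \(.reverts_to.amount)"
      else
        "expires \(.expires_at), any inherited limit applies again"
      end'
}
```

Branching on `type` rather than on which fields are present avoids misreading a user actor whose `name` and `email_address` are null.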

## Example

```bash
# Requires SPEND_LIMIT_INCREASE_REQUEST_ID and ANTHROPIC_API_KEY to be set.
curl "https://api.anthropic.com/v1/organizations/spend_limit_increase_requests/$SPEND_LIMIT_INCREASE_REQUEST_ID" \
    -H 'anthropic-version: 2026-10-21' \
    -H "Authorization: Bearer $ANTHROPIC_API_KEY"
```
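
To wait for a pending request to be approved or denied, a client could repeat this call until `status` changes. The sketch below assumes `jq` is installed. The helper name `wait_for_resolution`, its default attempt count and delay, and its exit codes are illustrative choices, not API recommendations.

```bash
# Hypothetical helper: polls until the request is no longer pending.
# Usage: wait_for_resolution ID [ATTEMPTS] [DELAY_SECONDS]
# Assumes jq is installed; the defaults (10 attempts, 30 s) are arbitrary.
wait_for_resolution() {
  request_id=$1
  attempts=${2:-10}
  delay=${3:-30}

  while [ "$attempts" -gt 0 ]; do
    # -f makes curl exit non-zero on HTTP errors; return 1 in that case.
    body=$(curl -fsS \
      "https://api.anthropic.com/v1/organizations/spend_limit_increase_requests/$request_id" \
      -H 'anthropic-version: 2026-10-21' \
      -H "Authorization: Bearer $ANTHROPIC_API_KEY") || return 1

    request_status=$(printf '%s' "$body" | jq -r '.status')
    if [ "$request_status" != "pending" ]; then
      printf '%s\n' "$request_status"
      return 0
    fi

    # Skip the sleep after the final attempt.
    attempts=$((attempts - 1))
    if [ "$attempts" -gt 0 ]; then sleep "$delay"; fi
  done

  # Still pending after the last attempt.
  return 2
}
```

The loop is bounded because a request that needs a manual decision may stay pending longer than a script should wait.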

### Response (200)

```json
{
  "id": "id",
  "actor": {
    "deleted": true,
    "email_address": "email_address",
    "name": "name",
    "type": "user_actor",
    "user_id": "user_01WxYzAbCdEfGhJkMnPqRsTu"
  },
  "created_at": "2019-12-27T18:11:19.117Z",
  "period": "daily",
  "resolution": {
    "type": "decision"
  },
  "resolved_at": "2019-12-27T18:11:19.117Z",
  "resolved_by": {
    "deleted": true,
    "email_address": "email_address",
    "name": "name",
    "type": "user_actor",
    "user_id": "user_01WxYzAbCdEfGhJkMnPqRsTu"
  },
  "spend_summary": {
    "actor": {
      "deleted": true,
      "email_address": "email_address",
      "name": "name",
      "type": "user_actor",
      "user_id": "user_01WxYzAbCdEfGhJkMnPqRsTu"
    },
    "amount": "50000",
    "auto_raise": {
      "expires_at": "2019-12-27T18:11:19.117Z",
      "reverts_to": {
        "amount": "50000",
        "type": "amount"
      },
      "spend_limit_increase_request_id": "spend_limit_increase_request_id"
    },
    "currency": "USD",
    "period": "daily",
    "period_to_date_spend": "12050.5",
    "scope": {
      "type": "user",
      "user_id": "user_01WxYzAbCdEfGhJkMnPqRsTu"
    },
    "source": {
      "type": "user",
      "user_id": "user_01WxYzAbCdEfGhJkMnPqRsTu"
    },
    "spend_limit_id": "spend_limit_id"
  },
  "status": "approved",
  "type": "spend_limit_increase_request"
}
```
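
Because `amount` is an integer string and `period_to_date_spend` can carry up to three decimal places, the remaining budget can be computed exactly in thousandths of a minor unit. This is a minimal sketch using the sample values above. The helpers `to_milli` and `remaining_minor` are hypothetical, and clamping overspend to zero is an assumption.

```bash
# Hypothetical helper: converts a decimal string with up to three decimal
# places into an integer count of thousandths of a minor unit.
# Assumption: the whole part has no leading zeros.
to_milli() {
  whole=${1%%.*}
  case "$1" in
    *.*) frac=${1#*.} ;;
    *) frac= ;;
  esac
  # Right-pad to exactly three digits.
  frac=$(printf '%.3s' "${frac}000")
  # The leading 1 stops values such as 050 from being read as octal.
  echo $((whole * 1000 + 1$frac - 1000))
}

# Hypothetical helper: remaining_minor AMOUNT PERIOD_TO_DATE_SPEND
# Pass the literal word null when no limit applies for the period.
remaining_minor() {
  if [ "$1" = "null" ]; then
    echo "no limit"
    return 0
  fi
  left=$(($(to_milli "$1") - $(to_milli "$2")))
  # Assumption: report overspend as zero remaining.
  if [ "$left" -lt 0 ]; then left=0; fi
  printf '%d.%03d\n' $((left / 1000)) $((left % 1000))
}

remaining_minor 50000 12050.5  # prints 37949.500
```

Integer arithmetic avoids floating-point rounding. The result can overstate the remaining budget when the spend reading is temporarily unavailable, since `period_to_date_spend` then reads as `"0"`.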