---
title: Get Token Usage By Dimension
url: https://platform.claude.com/docs/en/api/beta/organization/analytics/usage/list
---

# Get Token Usage By Dimension

**GET** `/v1/organizations/analytics/usage`

Get token usage across a date range, broken out by dimension.

Returns one row per combination of the requested `group_by[]` dimensions
(and per time bucket, when `time_bucket_width` is set) that has usage in
the range. Rows are ranked by the `order_by` metric or ordered by time
bucket, and every combination is returned across pages. With no
`group_by[]` and no `time_bucket_width`, a single row aggregates the whole
range. The report includes all usage, whether or not it is attributable to
a seat user.

Requires an API key with the `read:analytics` scope, or an Admin API key.

This endpoint is in beta and is not available to organizations with HIPAA
readiness enabled: their API requests return a 400 error. A parent
organization's report across its child organizations leaves out the child
organizations that have HIPAA readiness enabled. If the parent has child
organizations and all of them have HIPAA readiness enabled, the request
returns a 400 error.
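
A minimal sketch of a request that combines one dimension with a time bucket, so each row covers one model on one day. The function name `usage_by_model_per_day` is hypothetical, and the sketch assumes `ANTHROPIC_API_KEY` holds a key that is allowed to call this endpoint.

```bash
# Hypothetical helper: one row per (day, model) pair with usage, oldest day first.
# Arguments: starting_at, ending_at (ending_at is required with time_bucket_width).
# Assumption: ANTHROPIC_API_KEY is set in the environment.
usage_by_model_per_day() {
  # --data-urlencode keeps a "+02:00" style offset from being read as a space.
  curl -sS -G https://api.anthropic.com/v1/organizations/analytics/usage \
    -H 'anthropic-version: 2026-10-21' \
    -H 'anthropic-beta: analytics-usage-cost-2026-08-24' \
    -H "Authorization: Bearer $ANTHROPIC_API_KEY" \
    --data-urlencode "starting_at=$1" \
    --data-urlencode "ending_at=$2" \
    -d 'group_by[]=model' \
    -d 'time_bucket_width=1d' \
    -d 'order_by=time' \
    -d 'order=asc'
}
```

Calling `usage_by_model_per_day 2026-09-01T00:00:00Z 2026-09-08T00:00:00Z` should yield at most seven rows per model. It fetches only the first page, which holds 20 rows by default.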

## Query parameters

- `starting_at: string`

  Start of range, inclusive, as an RFC 3339 timestamp with a time zone. Must be no earlier than 2026-01-01T00:00:00Z and, on the first page, must fall on a UTC day no more than 456 days before the current UTC day.

  format: date-time

- `"actor_ids[]": optional array of string`

  Filter to usage attributed to specific identities, by tagged ID: a `user_...`, `svac_...` (service account), or `apikey_...` ID. An `apikey_` entry matches only usage attributed to the key itself, not usage on that key attributed to a user or service account (use `api_key_ids[]` for every request a key authenticated). Federated identities have no tagged ID; select them with `actor_types[]`. Use `group_by[]=actor` to break out per-identity values.

  maxItems: 100

- `"actor_types[]": optional array of BetaAnalyticsActorType`

  Filter to usage attributed to specific kinds of identity. Use `group_by[]=actor_type` to break out per-kind values.

  maxItems: 100

  - `"api_actor"`

  - `"federated_actor"`

  - `"service_account_actor"`

  - `"user_actor"`

- `"agent_ids[]": optional array of string`

  Filter to usage incurred by sessions of specific Claude Managed Agents agents. Use `group_by[]=agent_id` to break out per-agent values.

  maxItems: 100

- `"api_key_ids[]": optional array of string`

  Filter to usage authenticated by specific API keys, by tagged API key ID (`apikey_...`), whichever identity the usage is attributed to. Include an empty entry (`api_key_ids[]=`) to also match usage that no API key authenticated. Use `group_by[]=api_key_id` to break out per-key values; usage without a key has a null `api_key_id`.

  maxItems: 100

- `"claude_project_ids[]": optional array of string`

  Filter to usage in specific claude.ai Projects, by Project ID (for example `claude_proj_...` or `chan_...`), matched exactly. Usage outside a Project never matches. Use `group_by[]=claude_project_id` to break out per-Project values.

  maxItems: 100

- `"claude_tag_categories[]": optional array of BetaAnalyticsClaudeTagCategory`

  Filter to Claude Tag (Claude in Slack) usage in specific spend categories. Usage with no category never matches. Use `group_by[]=claude_tag_category` to break out per-category values.

  maxItems: 100

  - `"dm"`

  - `"engaged"`

  - `"monitoring"`

  - `"proactive"`

  - `"scheduled"`

- `"claude_tag_user_ids[]": optional array of string`

  Filter to Claude Tag (Claude in Slack) usage attributed to specific Slack users, by Slack user ID (for example `U0123ABCDEF`), not claude.ai user ID. Usage that is not Claude Tag, and Claude Tag usage not attributed to a single user, never matches. Use `group_by[]=claude_tag_user_id` to break out per-user values.

  maxItems: 100

- `"context_windows[]": optional array of BetaAnalyticsContextWindow`

  Filter to specific context-window pricing tiers. Use `group_by[]=context_window` to break out per-tier values.

  maxItems: 100

  - `"0-200k"`

  - `"200k-1M"`

- `"deployment_ids[]": optional array of string`

  Filter to usage incurred by Claude Managed Agents sessions that specific deployments started. Use `group_by[]=deployment_id` to break out per-deployment values.

  maxItems: 100

- `ending_at: optional string`

  End of range, exclusive. Required when `time_bucket_width` is set; otherwise defaults to the earlier of now and `starting_at` + 31 days. The range may span at most 31 days. With `claude_project_id` or a tag in `group_by[]`, the maximum range can be shorter and `ending_at` can be required: see the `claude_project_id` row field and `group_by[]`. A `starting_at` or `ending_at` in the last second of a minute, such as 23:59:59, counts as the start of the next minute.

  format: date-time

- `"environment_ids[]": optional array of string`

  Filter to usage incurred by Claude Managed Agents sessions that ran in specific environments. Use `group_by[]=environment_id` to break out per-environment values.

  maxItems: 100

- `exclude_deleted_users: optional boolean`

  If true, omit rows whose `actor` is a `user_actor` with `deleted: true`. Requires `group_by[]=actor`. Rows for other actor types, and rows whose `actor` is null, are always kept. A page may contain fewer than `limit` rows; use `has_more` and `next_page` to paginate as usual.

  default: false

- `"group_by[]": optional array of BetaAnalyticsUsageGroupBy or string`

  Dimensions to break usage out by (at most 5). The response has one row per combination of their values with usage in the range (and per time bucket, when `time_bucket_width` is set); every combination is returned across pages rather than a capped top set. When both `group_by[]` and `time_bucket_width` are omitted, a single row aggregates the whole range.

  Also takes up to 5 claude.ai Project tags, written as `tags.claude_project[<key>]` (for example, `tags.claude_project[cost_code]`); these don't count toward the 5 dimensions. `tags.claude_apps[<key>]` tags work the same way, and the two kinds share the limit of 5 tags. With `time_bucket_width` "1h" or "1m", `group_by[]` takes only 1 tag.

  A `tags.claude_apps[<key>]` tag shows the chat or session's value for usage with no `claude_project_id`, and otherwise the Project's value. If the Project has no value for the key, the tag is null. A value set on a chat or session while it's in that Project may or may not count.

  Grouping by a tag is subject to the date-range limits given on the `claude_project_id` row field, and cannot be combined with `group_by[]=rbac_group_id` or the `rbac_group_ids[]` filter. For those date-range limits, a single `tags.claude_apps[<key>]` key counts as grouping by Project. Combined with `claude_project_id`, it needs daily buckets or none. Combined with a Project tag or another `tags.claude_apps[<key>]` key, it counts as another dimension for those limits, though not toward the 5 dimensions.

  A request that groups by a tag returns a 400 error when it uses a parent organization's API key, or when the organization can't use these tags.

  maxItems: 100

  - `BetaAnalyticsUsageGroupBy = "actor" or "actor_type" or "agent_id" or 18 more`

    - `"actor"`

    - `"actor_type"`

    - `"agent_id"`

    - `"api_key_id"`

    - `"claude_project_id"`

    - `"claude_tag_category"`

    - `"claude_tag_user_id"`

    - `"context_window"`

    - `"deployment_id"`

    - `"environment_id"`

    - `"inference_geo"`

    - `"model"`

    - `"organization_id"`

    - `"product"`

    - `"rbac_group_id"`

    - `"service_tier"`

    - `"session_id"`

    - `"slack_channel_id"`

    - `"speed"`

    - `"user_profile_id"`

    - `"workspace_id"`

  - `string`

- `"inference_geos[]": optional array of BetaAnalyticsInferenceGeoFilter`

  Filter to specific inference regions. `not_available` matches rows where the region is unset. Use `group_by[]=inference_geo` to break out per-region values.

  maxItems: 100

  - `"global"`

  - `"not_available"`

  - `"us"`

- `limit: optional number`

  Number of rows per page (1-1000, default 20). On the cost endpoint only, `cost_type`/`token_type` fan-out rows do not count toward this limit, so `data` can exceed it there.

  default: 20, minimum: 1, maximum: 1000

- `"models[]": optional array of string`

  Models to include. Defaults to all models. Use `group_by[]=model` to break out per-model values.

  maxItems: 100

- `order: optional BetaAnalyticsUsageCostSortOrder`

  Sort direction of the `order_by` metric, or of the time buckets when `order_by` is `time` and `time_bucket_width` is set. Defaults to `desc`.

  - `"asc"`

  - `"desc"`

- `order_by: optional BetaAnalyticsUsageOrderBy`

  Row order. A metric ranks rows by that metric in the `order` direction. `time` orders rows by time bucket in the `order` direction (newest first by default) and, within a bucket, by `total_tokens`, highest first. `time` takes effect only with `time_bucket_width`; without it, `time` is the same as `total_tokens`. Defaults to `total_tokens`.

  - `"output_tokens"`

  - `"requests"`

  - `"time"`

  - `"total_tokens"`

  - `"uncached_input_tokens"`

- `"organization_ids[]": optional array of string`

  Filter a parent organization's report to specific child organizations, by organization UUID or `org_` ID; an ID that is not one of its child organizations matches nothing. The report leaves out child organizations with HIPAA readiness enabled, and naming one returns a 400 error. Requires an API key created at the parent organization level. Use `group_by[]=organization_id` to break out per-organization values.

  maxItems: 100

- `page: optional string`

  Opaque cursor from a previous response's `next_page` field.

- `"products[]": optional array of BetaAnalyticsUsageCostProductFilter`

  Product surfaces to include. Defaults to all products. Use `group_by[]=product` to break out per-product values.

  maxItems: 100

  - `"chat"`

  - `"chat_cowork_unified"`

  - `"claude_code"`

  - `"claude_console"`

  - `"claude_design"`

  - `"claude_in_chrome"`

  - `"claude_meetings"`

  - `"claude_tag"`

  - `"cowork"`

  - `"managed_agents_api"`

  - `"message_batches_api"`

  - `"messages_api"`

  - `"office_agent"`

  - `"science"`

- `"rbac_group_ids[]": optional array of string`

  Filter to usage attributed to specific RBAC groups. Accepts tagged RBAC group IDs (`rbac_group_...`) or bare group UUIDs. A row matches when the user belonged to any of the listed groups on the UTC day the usage occurred; usage with no group attribution never matches. Use `group_by[]=rbac_group_id` to break out per-group values.

  maxItems: 100

- `"service_tiers[]": optional array of BetaAnalyticsServiceTier`

  Filter to specific service tiers. Use `group_by[]=service_tier` to break out per-tier values.

  maxItems: 100

  - `"batch"`

  - `"flex"`

  - `"flex_discount"`

  - `"priority"`

  - `"priority_on_demand"`

  - `"standard"`

- `"session_ids[]": optional array of string`

  Filter to usage incurred by specific Claude Managed Agents sessions, by tagged session ID (`sesn_...`). Use `group_by[]=session_id` to break out per-session values.

  maxItems: 100

- `"slack_channel_ids[]": optional array of string`

  Filter to usage originating from specific Slack channels. Use `group_by[]=slack_channel_id` to break out per-channel values.

  maxItems: 100

- `"speeds[]": optional array of BetaAnalyticsSpeed`

  Filter to fast or standard inference mode. Use `group_by[]=speed` to break out per-mode values.

  maxItems: 100

  - `"fast"`

  - `"standard"`

- `tags: optional object`

  Filter by tag value. `tags[claude_project][cost_code][]=CC4410` matches the tags of the claude.ai Project the usage ran in. `tags[claude_apps][cost_code][]=CC4410` matches the value that `tags.claude_apps[cost_code]` shows in `group_by[]`.

  Values for one key combine with OR, and different keys combine with AND. An empty value matches usage with no value for that key. A request may hold at most 20 values across all keys. A filter's keys and values are part of the URL, so they can appear in request logs.

  A request with this filter returns a 400 error when it uses a parent organization's API key, or when the organization can't use these tags.

  - `claude_apps: optional map[array of string]`

  - `claude_project: optional map[array of string]`

- `time_bucket_width: optional BetaAnalyticsTimeBucketWidth`

  Time-bucket granularity. When set, rows are returned per time bucket (one per bucket and dimension combination with usage), each row's `starting_at` and `ending_at` are that bucket's bounds, and each per-bucket row counts toward `limit`. `ending_at` is required when `time_bucket_width` is set. With `time_bucket_width="1m"`, the range may span at most 24 hours, or 6 hours when `group_by[]` has `claude_project_id` or a tag. When omitted, each row aggregates the requested range with `starting_at` and `ending_at` each rounded down to the hour.

  - `"1d"`

  - `"1h"`

  - `"1m"`

- `"user_profile_ids[]": optional array of string`

  Filter to usage attributed to specific user profiles, by tagged user profile ID (`uprof_...`). Use `group_by[]=user_profile_id` to break out per-profile values.

  maxItems: 100

- `"workspace_ids[]": optional array of string`

  Filter to usage in specific workspaces, by tagged workspace ID (`wrkspc_...`). Use `group_by[]=workspace_id` to break out per-workspace values.

  maxItems: 100
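
The date-range limits are spread across `ending_at`, `time_bucket_width`, and the `claude_project_id` row field. This sketch gathers them into one lookup. The function `max_range_hours` and its grouping labels are hypothetical, it assumes the general 31-day limit applies wherever no shorter one is stated, and it leaves out the extra rules for `tags.claude_apps[<key>]` and parent organization keys.

```bash
# Hypothetical helper: print the longest allowed range, in hours.
# $1 = bucket width: none, 1d, 1h, or 1m
# $2 = grouping (hypothetical labels):
#   plain         no claude_project_id and no tag in group_by[]
#   project_only  only claude_project_id, Project tags, or both
#   project_plus  claude_project_id or a Project tag plus another dimension
max_range_hours() {
  case "$2:$1" in
    plain:1m) echo 24 ;;
    plain:none | plain:1d | plain:1h) echo 744 ;;      # 31 days
    project_only:1m) echo 6 ;;
    project_only:1h) echo 72 ;;                        # 3 days
    # Assumption: no shorter limit is stated, so the 31-day limit applies.
    project_only:none | project_only:1d) echo 744 ;;
    project_plus:none | project_plus:1d) echo 72 ;;    # ending_at also required
    *)
      echo "unsupported combination: $2 with bucket $1" >&2
      return 1
      ;;
  esac
}

max_range_hours 1h project_only  # prints 72
```

A client could use a check like this to split a long range into several requests before sending any of them.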
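
Tags use one spelling in `group_by[]` and another in the `tags` filter. A minimal sketch of both in one request, assuming the organization can use Project tags and has a `cost_code` key; the function name `usage_for_cost_code` is hypothetical.

```bash
# Hypothetical helper: usage tagged with the given cost_code, plus untagged usage.
# Arguments: starting_at, ending_at, cost_code value.
# Assumptions: ANTHROPIC_API_KEY is set and Projects carry a cost_code tag.
usage_for_cost_code() {
  # The two tags[...] entries share a key, so they combine with OR;
  # the empty entry matches usage with no value for that key.
  curl -sS -G https://api.anthropic.com/v1/organizations/analytics/usage \
    -H 'anthropic-version: 2026-10-21' \
    -H 'anthropic-beta: analytics-usage-cost-2026-08-24' \
    -H "Authorization: Bearer $ANTHROPIC_API_KEY" \
    --data-urlencode "starting_at=$1" \
    --data-urlencode "ending_at=$2" \
    --data-urlencode 'group_by[]=tags.claude_project[cost_code]' \
    --data-urlencode "tags[claude_project][cost_code][]=$3" \
    -d 'tags[claude_project][cost_code][]='
}
```

With `CC4410` as the third argument, the rows should show `CC4410` or null for `cost_code` under `group.tags.claude_project`.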

## Headers

- `"anthropic-version": optional string`

  The version of the Claude API you want to use.

  Read more about [versioning and the version history](https://platform.claude.com/docs/en/api/versioning?sdk=http).

- `"anthropic-beta": array of AnthropicBeta`

  This endpoint is in beta: requests must send `analytics-usage-cost-2026-08-24` in this header.

  - `string`

  - `"computer-use-2024-10-22"`

  - `"computer-use-2025-01-24"`

  - `"output-128k-2025-02-19"`

  - `"mcp-client-2025-04-04"`

  - `"mcp-client-2025-11-20"`

  - `"dev-full-thinking-2025-05-14"`

  - `"interleaved-thinking-2025-05-14"`

  - `"code-execution-2025-05-22"`

  - `"context-1m-2025-08-07"`

  - `"context-management-2025-06-27"`

  - `"model-context-window-exceeded-2025-08-26"`

  - `"fast-mode-2026-02-01"`

  - `"output-300k-2026-03-24"`

  - `"user-profiles-2026-03-24"`

  - `"user-profiles-2026-08-18"`

  - `"user-profiles-2026-09-04"`

  - `"advisor-tool-2026-03-01"`

  - `"managed-agents-2026-04-01"`

  - `"dreaming-2026-04-21"`

  - `"thinking-token-count-2026-05-13"`

  - `"server-side-fallback-2026-06-01"`

  - `"server-side-fallback-2026-07-01"`

  - `"fallback-credit-2026-06-01"`

  - `"fallback-credit-2026-07-01"`

  - `"agent-memory-2026-07-22"`

  - `"mid-conversation-tool-changes-2026-07-01"`

  - `"compact-2026-01-12"`

  - `"computer-use-2025-11-24"`

  - `"mcp-tunnels-2026-06-22"`

  - `"structured-outputs-2025-11-13"`

  - `"task-budgets-2026-03-13"`

  - `"thinking-display-updates-2026-08-18"`

  - `"mid-conversation-output-config-2026-07-01"`

  - `"thinking-binding-controls-2026-08-01"`

  - `"mid-conversation-system-clear-at-2026-08-21"`

  - `"compact-2026-09-04"`

  - `"inline-tools-2026-09-15"`

  - `"mcp-client-2026-09-15"`

  - `"ce-plugins-2026-09-01"`

  - `"spend-limit-reads-2026-09-26"`

  - `"telemetry-destinations-2026-08-11"`

  - `"webhooks-2026-10-07"`

  - `"admin-user-sign-out-2026-10-08"`

  - `"message-threads-2026-08-12"`

  - `"analytics-usage-cost-2026-08-24"`

  - `"experimental-claude-tag-2026-10-21"`

  - `"admin-ip-allowlist-2026-10-22"`

  - `"ce-claude-code-managed-settings-2026-10-06"`

  - `"ce-connectors-2026-09-16"`

  - `"ce-project-tags-2026-10-09"`

  - `"efs-2026-10-01"`

  - `"google-managed-data-controls-2026-09-01"`

  - `"mcp-client-2026-11-21"`

  - `"platform-efs-attestation-2026-11-05"`

  - `"resumption-2026-10-08"`

  - `"thinking-display-titles-2026-12-01"`

  - `"user-profiles-billing-2026-10-01"`

## Returns

- `data: array of BetaAnalyticsUsageItem`

  Rows for this page, in the order set by `order_by` and `order`: one per combination of the `group_by[]` dimensions (and per time bucket, when `time_bucket_width` is set) with usage or cost in the range, or a single row when neither `group_by[]` nor `time_bucket_width` is set. Rows split out by `cost_type` or `token_type` (cost endpoint only) stay adjacent and are ranked as one unit.

  - `ending_at: string`

    End of the period this row covers (exclusive), as an RFC 3339 UTC timestamp. When `time_bucket_width` is set, this is the end of the row's time bucket. Otherwise it is the requested `ending_at` (or, when omitted, the earlier of now and `starting_at` plus 31 days) rounded down to the hour, because without a time bucket the report covers whole hours.

    format: date-time

  - `group: BetaAnalyticsUsageGroup`

    The dimension values this row's usage is broken out by.

    - `actor: BetaAnalyticsActor or null`

      The identity the usage is attributed to: the user if one is attributed, else the service account, else the federated (cloud-platform) identity, else the API key. Populated only when `actor` is in `group_by[]`. Null for usage with no attributable identity, and for users' and federated identities' usage when the reader is a member who can see only some workspaces. Identities the server cannot render are also null, with each distinct identity in its own row.

      - `BetaAnalyticsReportUserActor object`

        - `type: "user_actor"`

          Actor type. Always `"user_actor"`.

        - `deleted: boolean`

          True when the account has been deleted, or when the user is no longer a member of the organization or its associated organizations (for example, their membership was removed or they were deprovisioned via your identity provider). `email_address` and `name` follow the rules described on those fields. The `user_id` is still populated for reconciliation.

        - `email_address: string or null`

          The user's current email address, including for most users who are no longer members of the organization. Null when the account has been deleted and for system-minted service accounts. Can also be withheld (null) for a user who is no longer a member.

        - `name: string or null`

          The user's current full name. `"Deleted User"` when the account has been deleted, or when the user is no longer a member and the organization hides removed users' names. Otherwise null when the user has not set one, or when `email_address` is withheld.

        - `user_id: string`

          Tagged user ID.

      - `BetaAnalyticsServiceAccountActor object`

        - `type: "service_account_actor"`

        - `service_account_id: string`

          Tagged service account ID.

      - `BetaAnalyticsFederatedActor object`

        - `type: "federated_actor"`

        - `provider: BetaAnalyticsFederatedActorProvider`

          The trusted provider that asserted the caller's identity.

          - `BetaAnalyticsFederatedActorAWSProvider object`

            - `type: "aws"`

            - `account_id: string`

              The AWS account the organization is bound to.

            - `signed_principal: string`

              The AWS-signed ARN of the IAM principal that made the requests.

          - `BetaAnalyticsFederatedActorAzureProvider object`

            - `type: "azure"`

            - `subscription_id: string`

              The Azure subscription the organization is bound to.

          - `BetaAnalyticsFederatedActorGCPProvider object`

            - `type: "gcp"`

            - `project_number: string`

              The Google Cloud project the organization is bound to.

          - `BetaAnalyticsFederatedActorOIDCProvider object`

            - `type: "oidc"`

            - `issuer: string or null`

              The federation issuer's URL.

        - `subject: string or null`

          The provider's identifier for the caller: on `aws`, the IAM principal ARN (one role is one actor across its sessions); on `gcp`, the caller's IAM principal identifier as Google Cloud reports it, such as `serviceAccount:<email>`, `user:<email>`, or a `principal://...` URI.

      - `BetaAnalyticsAPIActor object`

        - `type: "api_actor"`

        - `api_key_id: string`

          Tagged API key ID.

    - `actor_type: BetaAnalyticsActorType or null`

      Kind of identity the usage is attributed to; matches `actor.type` when `actor` is set. Populated only when `actor_type` is in `group_by[]`.

      - `"api_actor"`

      - `"federated_actor"`

      - `"service_account_actor"`

      - `"user_actor"`

    - `agent_id: string or null`

      Claude Managed Agents agent whose session incurred the usage. Populated only when `agent_id` is in `group_by[]`; null for usage outside a managed session.

    - `api_key_id: string or null`

      API key that authenticated the requests, as a tagged API key ID, whichever identity `actor` resolves to. Populated only when `api_key_id` is in `group_by[]`; null for usage not authenticated by an API key.

    - `claude_project_id: string or null`

      claude.ai Project the usage ran in, as its Project ID (for example `claude_proj_...` or `chan_...`), never the Project name. Claude Enterprise organizations only: where the organization can't use this dimension, a request that groups or filters by it returns a 400 error.

      Null unless `claude_project_id` is in `group_by[]`; also null for usage outside a Project, for products that do not record a Project, for most usage from before Project IDs were captured, and for some usage that had no Project assigned when it ran.

      Grouping by it cannot be combined with `group_by[]=rbac_group_id` or the `rbac_group_ids[]` filter.

      When grouping only by it, only by Project tags, or by both (on `/cost`, `cost_type` and `token_type` don't count as other dimensions), the date range may span at most 3 days with `time_bucket_width` "1h" and at most 6 hours with "1m". A parent organization's API key can group by it only with daily buckets or none, and can't group by a Project tag.

      Grouping by it or a Project tag together with any other dimension needs daily buckets or none, an `ending_at`, and a date range of at most 3 days; a parent organization's API key can't group that way.

    - `claude_tag_category: BetaAnalyticsClaudeTagCategory or null`

      Claude Tag (Claude in Slack) spend category: `engaged` (a person addressed Claude in a channel or thread), `proactive` (Claude responded without being addressed), `scheduled` (a scheduled routine ran), `monitoring` (Claude watching a channel it was asked to monitor), or `dm` (direct messages with Claude). Populated only when `claude_tag_category` is in `group_by[]`; null for usage that is not Claude Tag. New categories may be added over time.

      - `"dm"`

      - `"engaged"`

      - `"monitoring"`

      - `"proactive"`

      - `"scheduled"`

    - `claude_tag_user_id: string or null`

      Slack user ID (for example `U0123ABCDEF`) of the member the Claude Tag (Claude in Slack) usage is attributed to, not a claude.ai user ID. Populated only when `claude_tag_user_id` is in `group_by[]`; null for usage that is not Claude Tag and for Claude Tag usage that is not attributed to a single user (for example `monitoring`, and `proactive` usage Claude initiated), so per-user rows can sum to less than the Claude Tag total. Cannot be combined with `group_by[]=rbac_group_id` or the `rbac_group_ids[]` filter.

    - `context_window: BetaAnalyticsContextWindow or null`

      Context-window pricing tier of the usage or cost. Null unless `context_window` is in `group_by[]`; it can also be null on grouped rows with no context-window tier, such as code execution.

      - `"0-200k"`

      - `"200k-1M"`

    - `deployment_id: string or null`

      Deployment that started the Claude Managed Agents session. Populated only when `deployment_id` is in `group_by[]`; null for usage outside a managed session and for sessions no deployment started.

    - `environment_id: string or null`

      Claude Managed Agents environment the session ran in. Populated only when `environment_id` is in `group_by[]`; null for usage outside a managed session.

    - `inference_geo: BetaAnalyticsUsageCostInferenceGeo or null`

      Inference region of the usage or cost. Null unless `inference_geo` is in `group_by[]`; it can also be null on grouped rows where the region is not set (the rows that `inference_geos[]=not_available` matches).

      - `"global"`

      - `"us"`

    - `model: string or null`

      Model that produced the usage or cost, as a model name in the form the `models[]` filter accepts (for example, `claude-opus-5-5`). Null unless `model` is in `group_by[]`; it can also be null on grouped rows whose usage or cost is not attributed to a specific model, such as code execution or some flat fees.

    - `organization_id: string or null`

      UUID of the child organization the usage belongs to, on a parent organization's report across its children. Null unless `organization_id` is in `group_by[]`.

    - `product: string or null`

      Product surface that produced the usage or cost. Null unless `product` is in `group_by[]`; it can also be null on grouped rows whose usage cannot be attributed to a known surface. Some unattributed usage is reported as `other`. Values include `chat`, `claude_code`, `cowork`, `office_agent`, `claude_in_chrome`, `claude_design`, `claude_tag`, `chat_cowork_unified`, `claude_meetings`, and `science`.

      `claude_tag` is Claude Tag, the Claude product in Slack.

      `chat_cowork_unified` is Chat and Cowork unified, which puts Cowork's features inside claude.ai chat. Chat and Cowork usage by a member who has it turned on is reported under this value instead of `chat` or `cowork`. It is accepted as a filter only where Chat and Cowork unified is available.

      `claude_meetings` is work that Claude Meetings runs for the organization rather than for a user account. Some of that work is reported under `claude_code` instead, including work from before the organization's reports began to show `claude_meetings`. Other Claude Meetings usage, such as Claude using a member's connectors in a meeting, is reported as the member's own usage and not under `claude_meetings`.

      `science` is Claude Science. Use of the Claude Science plugin in chat and Cowork can be reported under `chat`, `cowork`, or `chat_cowork_unified` instead.

      `cc_security_autopatch` is work that Claude Security runs for the organization.

    - `rbac_group_id: string or null`

      RBAC group (team) the usage is attributed to, as a public tagged `rbac_group_...` ID. The activity resources use the same form for this key, so a team has one ID across resources, and the value round-trips as an `rbac_group_ids[]` filter value. Populated only when `rbac_group_id` is in `group_by[]`. A user in several groups contributes their full usage to each of those groups' rows, so the named-group rows overlap and their sum can exceed the organization total. A null value marks the single unassigned row: users in no group on that UTC day. For the true organization total, run the same query without `group_by[]`.

    - `service_tier: BetaAnalyticsServiceTier or null`

      Service tier the usage was served at. Populated only when `service_tier` is in `group_by[]`; null for usage with no service tier (for example, code execution).

      - `"batch"`

      - `"flex"`

      - `"flex_discount"`

      - `"priority"`

      - `"priority_on_demand"`

      - `"standard"`

    - `session_id: string or null`

      Claude Managed Agents session that incurred the usage. Populated only when `session_id` is in `group_by[]`; null for usage outside a managed session.

    - `slack_channel_id: string or null`

      Slack channel the usage originated from. Populated only when `slack_channel_id` is in `group_by[]`; null for usage outside Slack, for some Claude Tag usage that has no channel recorded, and for usage recorded before channel attribution was enabled.

    - `speed: BetaAnalyticsSpeed or null`

      Inference speed mode of the usage or cost: `fast` or `standard`. Null unless `speed` is in `group_by[]`.

      - `"fast"`

      - `"standard"`

    - `tags: map[map[string]] or null`

      The row's value for each tag in `group_by[]`, under its namespace, as in `{"claude_project": {"cost_code": "CC4410"}}`. Null unless a tag is in `group_by[]`. A value is null for usage with no value for that key. Keys match case-insensitively, so a row's key can differ in case from the key you sent. Under `claude_apps`, a value that isn't one of the key's values shows as `anthropic:unknown:<id>`, where `<id>` is the value's ID, or as `anthropic:unknown` if it has no ID. You can filter on these labels.

    - `user_profile_id: string or null`

      User profile the usage was attributed to, as a tagged `uprof_` ID. Populated only when `user_profile_id` is in `group_by[]`; null for usage that named no profile.

    - `workspace_id: string or null`

      Workspace the usage occurred in, as a tagged workspace ID, including a Claude Platform organization's default workspace. Populated only when `workspace_id` is in `group_by[]`; null for usage in a Claude Enterprise organization's default workspace, which is its only workspace.

  - `starting_at: string`

    Start of the period this row covers (inclusive), as an RFC 3339 UTC timestamp: the start of the row's time bucket when a time-bucket width is set, otherwise the requested `starting_at` rounded down to the hour.

    format: date-time

  - `usage: BetaAnalyticsUsageMetrics`

    Token usage for this row.

    - `cache_creation: BetaCacheCreation`

      The number of input tokens used to create cache entries, broken out by cache lifetime.

      - `ephemeral_1h_input_tokens: number`

        The number of input tokens used to create the 1-hour cache entry.

        default: 0, minimum: 0

      - `ephemeral_5m_input_tokens: number`

        The number of input tokens used to create the 5-minute cache entry.

        default: 0, minimum: 0

    - `cache_read_input_tokens: number`

      The number of input tokens read from the cache.

    - `output_tokens: number`

      The number of output tokens generated.

    - `requests: number or null`

      Number of API requests in this row's scope. For sandbox (code-execution) events, this counts execution spans rather than HTTP requests; these rows appear with `product: null`.

    - `server_tool_use: BetaAnalyticsServerToolUse`

      Server-side tool usage metrics.

      - `web_search_requests: number`

        The number of web search requests made.

    - `total_tokens: number`

      Total token count across all token types. This is the value the default `order_by` (`total_tokens`) sorts on.

    - `uncached_input_tokens: number`

      The number of uncached input tokens processed.

- `data_refreshed_at: string or null`

  RFC 3339 timestamp of the export this response was served from. Null when no export yet covers any part of the requested range, in which case `data` is empty. Data beyond this watermark is incomplete; for stable results, set `ending_at` to this value or earlier. Data is typically refreshed every 4 hours.

  Values can be revised as late events arrive and reconciliation runs, until about 7 days after the end of the calendar month the usage falls in; for example, values for October 1 can change until about November 7.

  format: date-time

- `has_more: boolean`

  Whether another page is available. When true, pass `next_page` as the `page` parameter to fetch it.

- `next_page: string or null`

  Opaque cursor for the next page, or null when `has_more` is false. Pass it as the `page` parameter, keeping the other parameters unchanged. A cursor can expire after the underlying data refreshes; the request then returns HTTP 410 and pagination must restart from the first page.
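
The pagination rules can be sketched as a loop that follows `next_page` and starts over on HTTP 410. The function `fetch_all_pages` and its cap of three restarts are hypothetical. To avoid extra dependencies it reads the cursor with `sed`, which assumes the cursor contains no escaped quotes and no other field is named `next_page`.

```bash
# Hypothetical helper: print every page body, one after another.
# Arguments are passed to curl unchanged on each request (the query parameters).
# Assumption: ANTHROPIC_API_KEY is set in the environment.
fetch_all_pages() {
  local pages='' cursor='' restarts=0 out status body
  while :; do
    # -w appends the HTTP status code as the last line of output.
    out=$(curl -sS -G -w '\n%{http_code}' \
      https://api.anthropic.com/v1/organizations/analytics/usage \
      -H 'anthropic-version: 2026-10-21' \
      -H 'anthropic-beta: analytics-usage-cost-2026-08-24' \
      -H "Authorization: Bearer $ANTHROPIC_API_KEY" \
      "$@" ${cursor:+--data-urlencode "page=$cursor"}) || return 1
    status=$(printf '%s\n' "$out" | tail -n 1)
    body=$(printf '%s\n' "$out" | sed '$d')

    if [ "$status" = 410 ] && [ "$restarts" -lt 3 ]; then
      # The cursor expired: discard collected pages and start from page one.
      restarts=$((restarts + 1))
      pages=''
      cursor=''
      continue
    fi
    if [ "$status" != 200 ]; then
      echo "request failed with HTTP $status" >&2
      return 1
    fi

    pages="$pages$body
"
    # Assumption: simple cursor string; a null next_page yields an empty value.
    cursor=$(printf '%s\n' "$body" |
      sed -n 's/.*"next_page": *"\([^"]*\)".*/\1/p' | tail -n 1)
    if [ -z "$cursor" ]; then
      break
    fi
  done
  printf '%s' "$pages"
}
```

Call it as `fetch_all_pages -d 'starting_at=2026-09-01T00:00:00Z' -d 'group_by[]=model'`. Pages are buffered until the end so that a restart does not print rows twice. Where `jq` is available, `jq -r '.next_page // empty'` is a sturdier way to read the cursor.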
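
Two freshness rules follow from `data_refreshed_at`: cap `ending_at` at the watermark, and treat values as provisional until about 7 days after their month ends. A minimal sketch with hypothetical function names, assuming both timestamps use the same UTC `YYYY-MM-DDThh:mm:ssZ` form so that text order matches time order.

```bash
# Hypothetical helper: the earlier of the wanted ending_at and the watermark.
# Assumption: both arguments are UTC timestamps in the same format.
stable_ending_at() {
  printf '%s\n%s\n' "$1" "$2" | LC_ALL=C sort | sed -n 1p
}

# Hypothetical helper: approximate date after which a day's values stop changing,
# taken as the 7th of the month after the usage date (YYYY-MM-DD).
approx_settle_date() {
  local year="${1%%-*}" rest="${1#*-}" month
  month="${rest%%-*}"
  month="${month#0}"  # drop a leading zero so "09" is not read as octal
  if [ "$month" -eq 12 ]; then
    year=$((year + 1))
    month=1
  else
    month=$((month + 1))
  fi
  printf '%04d-%02d-07\n' "$year" "$month"
}

stable_ending_at 2026-10-02T00:00:00Z 2026-10-01T04:02:11Z  # prints 2026-10-01T04:02:11Z
approx_settle_date 2026-10-01                               # prints 2026-11-07
```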
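
Rows grouped by `rbac_group_id` overlap, so adding them up overstates the total. This sketch reproduces the effect locally; the users, groups, token counts, and function names are all hypothetical, and `unassigned` stands in for the null row.

```bash
# Hypothetical data: user, tokens, comma-separated groups.
sample='alice 100 eng,ops
bob 50 eng
carol 30 unassigned'

# Total with no grouping: each user counted once.
org_total() {
  awk '{ total += $2 } END { print total }'
}

# One row per group: a user's full usage is added to every group they belong to.
group_rows() {
  awk '{ n = split($3, g, ","); for (i = 1; i <= n; i++) sum[g[i]] += $2 }
       END { for (k in sum) print k, sum[k] }' | LC_ALL=C sort
}

printf '%s\n' "$sample" | org_total               # prints 180
printf '%s\n' "$sample" | group_rows | org_total  # prints 280
```

The group rows sum to 280 because `alice` is counted under both `eng` and `ops`.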

## Errors

Any method can also return the general [HTTP errors](https://platform.claude.com/docs/en/api/errors?sdk=http).

Each code below is the value of `error.details.error_code` in the response body.

- `cmek_key_disabled` (HTTP status 400)

  The workspace's customer-managed encryption key is disabled or revoked. Re-enable the key, then retry.
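
Several conditions return HTTP 400, so a client may need `error.details.error_code` to tell them apart. A minimal sketch with a hypothetical `next_step` function; it reads the code with `sed`, assuming `error_code` appears once in the body as a plain string.

```bash
# Hypothetical helper: suggest an action for a failed request.
# Arguments: HTTP status, response body.
next_step() {
  local code
  # Assumption: a single "error_code" string field; empty when absent.
  code=$(printf '%s\n' "$2" | sed -n 's/.*"error_code": *"\([^"]*\)".*/\1/p')
  case "$1:$code" in
    400:cmek_key_disabled) echo 're-enable the key, then retry' ;;
    410:*) echo 'restart pagination from the first page' ;;
    *) echo 'see the general HTTP errors' ;;
  esac
}

# The body is trimmed to the one documented field.
next_step 400 '{"error": {"details": {"error_code": "cmek_key_disabled"}}}'
```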

## Example

```bash
curl -G https://api.anthropic.com/v1/organizations/analytics/usage \
    -H 'anthropic-version: 2026-10-21' \
    -H 'anthropic-beta: analytics-usage-cost-2026-08-24' \
    -H "Authorization: Bearer $ANTHROPIC_API_KEY" \
    -d 'starting_at=2026-09-01T00:00:00Z'
```

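### Response (200)

The sample populates every `group` field to show its shape; in a real response, fields that are not in `group_by[]` are null.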

```json
{
  "data": [
    {
      "ending_at": "2026-10-01T00:00:00Z",
      "group": {
        "actor": {
          "deleted": false,
          "email_address": "user@example.com",
          "name": "Jane Doe",
          "type": "user_actor",
          "user_id": "user_01WxYzAbCdEfGhJkMnPqRsTu"
        },
        "actor_type": "user_actor",
        "agent_id": "agent_01VHd3EAGJ6PLkP9LM7DDu3f",
        "api_key_id": "apikey_01BcDeFgHjKmNpQrStUvWxYz",
        "claude_project_id": "claude_proj_01Nm7PqRsTuVwXyZaBcDeFgH",
        "claude_tag_category": "dm",
        "claude_tag_user_id": "U0123ABCDEF",
        "context_window": "0-200k",
        "deployment_id": "depl_01JFC6ihzZHtAuyHsaENdJhY",
        "environment_id": "env_017oTjuGedHtjhJauVC5xGJD",
        "inference_geo": "global",
        "model": "claude-opus-5-5",
        "organization_id": "12345678-1234-5678-1234-567812345678",
        "product": "chat",
        "rbac_group_id": "rbac_group_012rppKaSVsmTo6NqRDXQXNF",
        "service_tier": "standard",
        "session_id": "sesn_0187kPDyNCwibNNvfaPEApCJ",
        "slack_channel_id": "C0123ABCDEF",
        "speed": "fast",
        "tags": {
          "foo": {
            "foo": "string"
          }
        },
        "user_profile_id": "uprof_01M33NeYUQK2WV9PpYcsPHLi",
        "workspace_id": "wrkspc_01AbCdEfGhJkLmNpQrStUvWx"
      },
      "starting_at": "2026-09-01T00:00:00Z",
      "usage": {
        "cache_creation": {
          "ephemeral_1h_input_tokens": 0,
          "ephemeral_5m_input_tokens": 0
        },
        "cache_read_input_tokens": 3200000,
        "output_tokens": 891000,
        "requests": 128,
        "server_tool_use": {
          "web_search_requests": 10
        },
        "total_tokens": 5375500,
        "uncached_input_tokens": 1284500
      }
    }
  ],
  "data_refreshed_at": "2026-10-01T04:02:11Z",
  "has_more": true,
  "next_page": "next_page"
}
```
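
As a check on `total_tokens`, this sketch adds the sample row's token fields. The function `sum_tokens` is hypothetical. Including the two cache-creation fields is an assumption based on "all token types"; both are 0 in the sample, so the sample cannot confirm it.

```bash
# Hypothetical helper: add a row's token fields.
# Arguments: uncached input, cache read, 1h cache creation, 5m cache creation, output.
# Assumption: cache-creation tokens count toward total_tokens.
sum_tokens() {
  echo $(($1 + $2 + $3 + $4 + $5))
}

sum_tokens 1284500 3200000 0 0 891000  # prints 5375500, the sample's total_tokens
```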

## Example (Claude Platform on AWS)

```bash
# curl signs the request with AWS Signature Version 4, using the credentials in --user.
curl -G "https://aws-external-anthropic.$AWS_REGION.api.aws/v1/organizations/analytics/usage" \
    -H 'anthropic-version: 2026-10-21' \
    -H 'anthropic-beta: analytics-usage-cost-2026-08-24' \
    --aws-sigv4 "aws:amz:$AWS_REGION:aws-external-anthropic" \
    --user "$AWS_ACCESS_KEY_ID:$AWS_SECRET_ACCESS_KEY" \
    -H "x-amz-security-token: $AWS_SESSION_TOKEN" \
    -H "anthropic-workspace-id: $ANTHROPIC_AWS_WORKSPACE_ID" \
    -d 'starting_at=2026-09-01T00:00:00Z'
```

## Example (Google Cloud, Anthropic managed)

```bash
# Authenticates with an access token from Application Default Credentials.
curl -G "https://claude.googleapis.com/v1/projects/$ANTHROPIC_GOOGLE_CLOUD_PROJECT/locations/global/claudeOrganization/invoke/v1/organizations/analytics/usage" \
    -H 'anthropic-version: 2026-10-21' \
    -H 'anthropic-beta: analytics-usage-cost-2026-08-24' \
    -H "Authorization: Bearer $(gcloud auth application-default print-access-token)" \
    -d 'starting_at=2026-09-01T00:00:00Z'
```