---
title: Get Token Usage Over Time
url: https://platform.claude.com/docs/en/api/beta/organization/analytics/usage_report/list
---

# Get Token Usage Over Time

**GET** `/v1/organizations/analytics/usage_report`

[Legacy] Get token usage over time across a date range.

Returns token usage bucketed by minute, hour, or day, optionally broken down by one or more `group_by[]` dimensions, such as product or model. Available to organizations on a Claude Enterprise plan. Requires an API key with the `read:analytics` scope.

This endpoint is one of the legacy Claude Enterprise usage and cost reports. For new integrations, use [`GET /v1/organizations/analytics/usage`](https://platform.claude.com/docs/en/api/beta/organization/analytics/usage/list?sdk=http) in the Usage and Cost Analytics API instead. To move an existing integration, see [Migrate from the Claude Enterprise usage and cost reports](https://platform.claude.com/docs/en/manage-claude/usage-cost-analytics-api?sdk=http#migrate-from-enterprise-analytics-reports).

## Query parameters

- `starting_at: string`

  Start of range, inclusive, as an RFC 3339 timestamp with a time zone. Must be no earlier than 2026-01-01T00:00:00Z and, on the first page, must fall on a UTC day no more than 456 days before the current UTC day.

  format: date-time

- `bucket_width: optional "1d" or "1h" or "1m"`

  Time bucket granularity.

  default: 1d

  - `"1d"`

  - `"1h"`

  - `"1m"`

- `"claude_tag_categories[]": optional array of BetaAnalyticsClaudeTagCategory`

  Filter to Claude Tag (Claude in Slack) usage in specific spend categories. Usage with no category never matches. Use `group_by[]=claude_tag_category` to break out per-category values.

  maxItems: 100

  - `"dm"`

  - `"engaged"`

  - `"monitoring"`

  - `"proactive"`

  - `"scheduled"`

- `"claude_tag_user_ids[]": optional array of string`

  Filter to Claude Tag (Claude in Slack) usage attributed to specific Slack users, by Slack user ID (for example `U0123ABCDEF`), not claude.ai user ID. Usage that is not Claude Tag, and Claude Tag usage not attributed to a single user, never matches. Use `group_by[]=claude_tag_user_id` to break out per-user values.

  maxItems: 100

- `"context_windows[]": optional array of BetaAnalyticsContextWindow`

  Filter to specific context-window pricing tiers. Use `group_by[]=context_window` to break out per-tier values.

  maxItems: 100

  - `"0-200k"`

  - `"200k-1M"`

- `ending_at: optional string`

  End of range, exclusive. When omitted, defaults to the earlier of now and `starting_at` + 31 days. The range may span at most 31 days. A `starting_at` or `ending_at` in the last second of a minute, such as 23:59:59, counts as the start of the next minute.

  format: date-time

- `"group_by[]": optional array of "claude_tag_category" or "claude_tag_user_id" or "context_window" or 6 more`

  Dimensions to break each time bucket out by. Defaults to no grouping (one total per bucket). Each bucket reports at most its top 100 groups; a group beyond that cap has no row in that bucket (there is no remainder row), so grouped buckets are not exhaustive when a dimension has more than 100 distinct values.

  maxItems: 100

  - `"claude_tag_category"`

  - `"claude_tag_user_id"`

  - `"context_window"`

  - `"inference_geo"`

  - `"model"`

  - `"product"`

  - `"rbac_group_id"`

  - `"slack_channel_id"`

  - `"speed"`

- `"inference_geos[]": optional array of BetaAnalyticsInferenceGeoFilter`

  Filter to specific inference regions. `not_available` matches rows where the region is unset. Use `group_by[]=inference_geo` to break out per-region values.

  maxItems: 100

  - `"global"`

  - `"not_available"`

  - `"us"`

- `limit: optional number`

  Maximum number of time buckets per page. Defaults and caps vary by `bucket_width` (`1d`: default 7, max 31; `1h`: default 24, max 168; `1m`: default 60, max 256).

  minimum: 1

- `"models[]": optional array of string`

  Models to include. Defaults to all models. Use `group_by[]=model` to break out per-model values.

  maxItems: 100

- `page: optional string`

  Opaque cursor from a previous response's `next_page` field.

- `"products[]": optional array of BetaAnalyticsProductFilter`

  Product surfaces to include. Defaults to all products. Use `group_by[]=product` to break out per-product values.

  maxItems: 100

  - `"chat"`

  - `"chat_cowork_unified"`

  - `"claude-tag"`

  - `"claude_code"`

  - `"claude_design"`

  - `"claude_in_chrome"`

  - `"claude_meetings"`

  - `"cowork"`

  - `"office_agent"`

  - `"science"`

- `"rbac_group_ids[]": optional array of string`

  Filter to usage attributed to specific RBAC groups. Accepts tagged RBAC group IDs (`rbac_group_...`) or bare group UUIDs. A row matches when the user belonged to any of the listed groups on the (UTC) day the usage occurred; usage with no group attribution never matches. Use `group_by[]=rbac_group_id` to break out per-group values.

  maxItems: 100

- `"slack_channel_ids[]": optional array of string`

  Filter to usage originating from specific Slack channels. Use `group_by[]=slack_channel_id` to break out per-channel values.

  maxItems: 100

- `"speeds[]": optional array of "fast" or "standard"`

  Filter to fast or standard inference mode. Use `group_by[]=speed` to break out per-mode values.

  maxItems: 100

  - `"fast"`

  - `"standard"`

- `"user_ids[]": optional array of string`

  Filter to specific users by tagged user ID.

  maxItems: 100
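
Because a single request may span at most 31 days, a longer period has to be requested as several consecutive ranges. The following is a minimal sketch of that split, assuming GNU `date`; the `split_range` helper is hypothetical and not part of the API.

```bash
# Hypothetical helper: print one "starting_at ending_at" pair per line,
# each pair covering at most 31 days.
# Assumption: GNU date, whose -d flag parses RFC 3339 and @epoch values.
split_range() {
  local start end next
  local max=$((31 * 86400))  # 31 days, in seconds
  start=$(date -u -d "$1" +%s)
  end=$(date -u -d "$2" +%s)
  while [ "$start" -lt "$end" ]; do
    next=$((start + max))
    # Clamp the final window to the requested end.
    if [ "$next" -gt "$end" ]; then next=$end; fi
    printf '%s %s\n' \
      "$(date -u -d "@$start" +%Y-%m-%dT%H:%M:%SZ)" \
      "$(date -u -d "@$next" +%Y-%m-%dT%H:%M:%SZ)"
    start=$next
  done
}

split_range 2026-07-01T00:00:00Z 2026-08-15T00:00:00Z
# 2026-07-01T00:00:00Z 2026-08-01T00:00:00Z
# 2026-08-01T00:00:00Z 2026-08-15T00:00:00Z
```

Each window reuses the previous window's end as its start. Since `starting_at` is inclusive and `ending_at` is exclusive, the windows neither overlap nor leave gaps.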

## Headers

- `"anthropic-version": optional string`

  The version of the Claude API you want to use.

  Read more about [versioning and our version history](https://platform.claude.com/docs/en/api/versioning?sdk=http).

## Returns

- `data: array of BetaAnalyticsUsageReportTimeBucket`

  Time buckets for this page, oldest first: one per `bucket_width` interval, including intervals with no data (their `results` list is empty). A page holds at most `limit` buckets.

  - `ending_at: string`

    End of the time bucket (exclusive) in RFC 3339 format.

    format: date-time

  - `results: array of BetaAnalyticsUsageBucketedResult`

    Rows for this time bucket. Empty when the bucket has no data; otherwise a single combined row when `group_by[]` is omitted, or one row per group (subject to the per-bucket group cap described on the `group_by[]` parameter).

    - `cache_creation: BetaCacheCreation`

      Input tokens used for cache creation, broken out by cache entry lifetime.

      - `ephemeral_1h_input_tokens: number`

        The number of input tokens used to create the 1-hour cache entry.

        default: 0, minimum: 0

      - `ephemeral_5m_input_tokens: number`

        The number of input tokens used to create the 5-minute cache entry.

        default: 0, minimum: 0

    - `cache_read_input_tokens: number`

      The number of input tokens read from the cache.

    - `claude_tag_category: BetaAnalyticsClaudeTagCategory or null`

      Claude Tag (Claude in Slack) spend category: `engaged` (a person addressed Claude in a channel or thread), `proactive` (Claude responded without being addressed), `scheduled` (a scheduled routine ran), `monitoring` (Claude watched a channel it was asked to monitor), or `dm` (direct messages with Claude). Populated only when `claude_tag_category` is in `group_by[]`; null for usage that is not Claude Tag. New categories may be added over time.

      - `"dm"`

      - `"engaged"`

      - `"monitoring"`

      - `"proactive"`

      - `"scheduled"`

    - `claude_tag_user_id: string or null`

      Slack user ID (for example `U0123ABCDEF`) of the member the Claude Tag (Claude in Slack) usage is attributed to; this is not a claude.ai user ID. Populated only when `claude_tag_user_id` is in `group_by[]`. Null for usage that is not Claude Tag and for Claude Tag usage that is not attributed to a single user (for example, `monitoring` usage and `proactive` usage that Claude initiated), so per-user rows can sum to less than the Claude Tag total. This dimension cannot be combined with `group_by[]=rbac_group_id` or the `rbac_group_ids[]` filter.

    - `context_window: BetaAnalyticsContextWindow or null`

      Context-window pricing tier of the usage or cost. Null unless `context_window` is in `group_by[]`; it can also be null on grouped rows with no context-window tier, such as code execution.

      - `"0-200k"`

      - `"200k-1M"`

    - `inference_geo: "global" or "us" or null`

      Inference region of the usage or cost. Null unless `inference_geo` is in `group_by[]`; it can also be null on grouped rows where the region is not set (the rows that `inference_geos[]=not_available` matches).

      - `"global"`

      - `"us"`

    - `model: string or null`

      Model that produced the usage or cost, as a model name in the form the `models[]` filter accepts (for example, `claude-opus-5-5`). Null unless `model` is in `group_by[]`; it can also be null on grouped rows whose usage or cost is not attributed to a specific model, such as code execution or some flat fees.

    - `output_tokens: number`

      The number of output tokens generated.

    - `product: string or null`

      Product surface that produced the usage or cost. Null unless `product` is in `group_by[]`; it can also be null on grouped rows whose usage cannot be attributed to a known surface. Values include `chat`, `claude_code`, `cowork`, `office_agent`, `claude_in_chrome`, `claude_design`, `claude-tag`, `chat_cowork_unified`, `claude_meetings`, `science`, and `cc_security_autopatch`. Some unattributed usage is reported as `other`.

      - `claude-tag`: Claude Tag, the Claude product in Slack.

      - `chat_cowork_unified`: Chat and Cowork unified, which provides Cowork's features inside claude.ai chat. Chat and Cowork usage by a member who has it turned on is reported under this value instead of `chat` or `cowork`. It is accepted as a filter only where Chat and Cowork unified is available.

      - `claude_meetings`: work that Claude Meetings runs for the organization rather than for a user account. Some of that work is reported under `claude_code` instead, including work from before the organization's reports began to show `claude_meetings`. Other Claude Meetings usage, such as Claude using a member's connectors in a meeting, is reported as the member's own usage and not under `claude_meetings`.

      - `science`: Claude Science. Use of the Claude Science plugin in chat and Cowork can be reported under `chat`, `cowork`, or `chat_cowork_unified` instead.

      - `cc_security_autopatch`: work that Claude Security runs for the organization.

    - `rbac_group_id: string or null`

      RBAC group (team) the usage is attributed to, as a public tagged ID (`rbac_group_...`). The activity resources use the same form for this key, so a team has one ID across resources, and the value can be passed back as an `rbac_group_ids[]` filter value. Populated only when `rbac_group_id` is in `group_by[]`. Attribution uses any-membership semantics: a user in several groups contributes their full usage to each of those groups' rows, so the named-group rows overlap and their sum can exceed the organization total. A null value marks the single unassigned row, which covers users in no group on that (UTC) day. For the true organization total, run the same query without `group_by[]`.

    - `requests: number or null`

      Number of API requests in this row's scope. For sandbox or code-execution events, this counts execution spans rather than HTTP requests (these rows have `product: null`).

    - `server_tool_use: BetaAnalyticsServerToolUse`

      Server-side tool usage metrics.

      - `web_search_requests: number`

        The number of web search requests made.

    - `slack_channel_id: string or null`

      Slack channel the usage originated from. Populated only when `slack_channel_id` is in `group_by[]`; null for usage outside Slack, for some Claude Tag usage that has no channel recorded, and for usage recorded before channel attribution was enabled.

    - `speed: "fast" or "standard" or null`

      Inference speed mode of the usage or cost: `fast` or `standard`. Null unless `speed` is in `group_by[]`.

      - `"fast"`

      - `"standard"`

    - `uncached_input_tokens: number`

      The number of uncached input tokens processed.

  - `starting_at: string`

    Start of the time bucket (inclusive) in RFC 3339 format.

    format: date-time

- `data_refreshed_at: string or null`

  RFC 3339 timestamp of the newest data refresh this request reads, determined when the first page is served. Later pages return the same value unless the first page returned null. Null when no export yet covers any part of the requested range, in which case every bucket's `results` list is empty.

  Buckets beyond this watermark are incomplete; for stable results, set `ending_at` to this value or earlier. Data is typically refreshed every 4 hours. Values can be revised as late events arrive and reconciliation runs, until about 7 days after the end of the calendar month the usage falls in; for example, values for October 1 can change until about November 7.

  format: date-time

- `has_more: boolean`

  Whether another page is available. When true, pass `next_page` as the `page` parameter to fetch it.

- `next_page: string or null`

  Opaque cursor for the next page, or null when `has_more` is false. Pass it as the `page` parameter, keeping the other parameters unchanged. A cursor can expire after the underlying data refreshes; the request then returns HTTP 410 and pagination must restart from the first page.

- `organization_id: string`

  ID of the organization.
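
The `has_more`, `next_page`, and HTTP 410 rules can be combined into one pagination loop. This is a minimal sketch, assuming `curl` and `jq` are installed and `ANTHROPIC_API_KEY` is set; the `fetch_usage` helper and its limit of three restarts are illustrative assumptions, not API behavior.

```bash
# Hypothetical helper: write every time bucket, one JSON object per line, to a file.
# Usage: fetch_usage 2026-09-01T00:00:00Z 2026-10-01T00:00:00Z buckets.jsonl
fetch_usage() {
  local start=$1 end=$2 out=$3
  local page="" restarts=0 status body
  body=$(mktemp)
  : > "$out"
  while :; do
    # Keep the other parameters identical on every page; only add the cursor.
    set -- --data-urlencode "starting_at=$start" --data-urlencode "ending_at=$end"
    if [ -n "$page" ]; then set -- "$@" --data-urlencode "page=$page"; fi
    status=$(curl -sS -G https://api.anthropic.com/v1/organizations/analytics/usage_report \
      -H 'anthropic-version: 2026-10-21' \
      -H "Authorization: Bearer $ANTHROPIC_API_KEY" \
      -o "$body" -w '%{http_code}' "$@")
    case $status in
      200) ;;
      410)
        # Cursor expired: discard partial output and restart from the first page.
        restarts=$((restarts + 1))
        if [ "$restarts" -gt 3 ]; then  # assumption: give up after 3 restarts
          echo "cursor kept expiring" >&2; rm -f "$body"; return 1
        fi
        page=""
        : > "$out"
        continue ;;
      *) echo "unexpected HTTP status: $status" >&2; rm -f "$body"; return 1 ;;
    esac
    jq -c '.data[]' "$body" >> "$out"
    if [ "$(jq -r '.has_more' "$body")" != true ]; then break; fi
    page=$(jq -r '.next_page' "$body")
  done
  rm -f "$body"
}
```

Truncating the output file on a 410 avoids mixing buckets read before and after a data refresh.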

## Example

```bash
curl -G https://api.anthropic.com/v1/organizations/analytics/usage_report \
    -H 'anthropic-version: 2026-10-21' \
    -H "Authorization: Bearer $ANTHROPIC_API_KEY" \
    -d 'starting_at=2026-09-01T00:00:00Z'
```
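
To break usage out by dimension, array parameters such as `group_by[]` and `products[]` can be supplied once per value. The sketch below requests hourly buckets for two products, grouped by model and product. The `hourly_usage_by_model` name is hypothetical, and repeating the key for each array value is an assumption based on the `[]` suffix.

```bash
# Hypothetical helper: hourly usage for chat and Claude Code, grouped by model and product.
# Usage: hourly_usage_by_model 2026-09-01T00:00:00Z 2026-09-02T00:00:00Z
# Assumption: each array value is sent as a repeated key.
hourly_usage_by_model() {
  curl -sS -G https://api.anthropic.com/v1/organizations/analytics/usage_report \
    -H 'anthropic-version: 2026-10-21' \
    -H "Authorization: Bearer $ANTHROPIC_API_KEY" \
    --data-urlencode "starting_at=$1" \
    --data-urlencode "ending_at=$2" \
    -d 'bucket_width=1h' \
    -d 'group_by[]=model' \
    -d 'group_by[]=product' \
    -d 'products[]=chat' \
    -d 'products[]=claude_code'
}
```

A one-day range produces 24 hourly buckets, which matches the default `limit` for `1h`. `--data-urlencode` keeps a `+` in a time zone offset from being read as a space.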

### Response (200)

```json
{
  "data": [
    {
      "ending_at": "2019-12-27T18:11:19.117Z",
      "results": [
        {
          "cache_creation": {
            "ephemeral_1h_input_tokens": 0,
            "ephemeral_5m_input_tokens": 0
          },
          "cache_read_input_tokens": 0,
          "claude_tag_category": "dm",
          "claude_tag_user_id": "U0123ABCDEF",
          "context_window": "0-200k",
          "inference_geo": "global",
          "model": "claude-opus-5-5",
          "output_tokens": 0,
          "product": "chat",
          "rbac_group_id": "rbac_group_012rppKaSVsmTo6NqRDXQXNF",
          "requests": 0,
          "server_tool_use": {
            "web_search_requests": 10
          },
          "slack_channel_id": "C0123ABCDEF",
          "speed": "fast",
          "uncached_input_tokens": 0
        }
      ],
      "starting_at": "2019-12-27T18:11:19.117Z"
    }
  ],
  "data_refreshed_at": "2019-12-27T18:11:19.117Z",
  "has_more": true,
  "next_page": "next_page",
  "organization_id": "org_013FP9SaFPBg7Kw7fetjn6cF"
}
```
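
One way to consume a response of this shape is to reduce each bucket to input and output totals. This is a minimal sketch using `jq`; the `summarize_buckets` helper is hypothetical, and it assumes the uncached, cache-read, and cache-creation counts do not overlap and can be added together.

```bash
# Hypothetical helper: read a response on stdin and print one tab-separated line
# per bucket: starting_at, input tokens, output tokens.
# Assumption: the four input-token counts are disjoint, so their sum is total input.
summarize_buckets() {
  jq -r '
    .data[]
    | [ .starting_at,
        (.results
          | map(.uncached_input_tokens
                + .cache_read_input_tokens
                + .cache_creation.ephemeral_1h_input_tokens
                + .cache_creation.ephemeral_5m_input_tokens)
          | add // 0),                          # empty bucket: add is null, use 0
        (.results | map(.output_tokens) | add // 0)
      ]
    | @tsv'
}

# Usage: summarize_buckets < response.json
```

These sums are only true totals for ungrouped queries. Grouped buckets are capped at 100 groups, and `rbac_group_id` rows overlap, so summing them can undercount or overcount.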