---
title: Get Tunnel
url: https://platform.claude.com/docs/en/api/beta/tunnels/retrieve
---

# Get Tunnel

**GET** `/v1/tunnels/{tunnel_id}`

The Tunnels API is in research preview. It requires the `anthropic-beta: mcp-tunnels-2026-06-22` header and may change without a deprecation period. It supersedes the Admin API endpoints at `/v1/organizations/tunnels`, which remain available during a migration window.

Fetches a tunnel by ID.

## Path parameters

- `tunnel_id: string`

  ID of the tunnel (`tnl_...`).
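A minimal sketch of how `tunnel_id` fills the path template, assuming the `https://api.anthropic.com` base URL used in the Example section. The `tunnel_url` helper and the ID `tnl_example` are hypothetical. The check covers only the documented `tnl_` prefix, since the rest of the ID format is not specified here.

```bash
# Hypothetical helper (not part of the API): print the request URL for a tunnel ID.
tunnel_url() {
  case "$1" in
    # Accept the tnl_ prefix followed by at least one character.
    tnl_?*) printf 'https://api.anthropic.com/v1/tunnels/%s\n' "$1" ;;
    *) echo "expected a tunnel ID starting with tnl_, got: $1" >&2; return 1 ;;
  esac
}

# tnl_example is a placeholder, not a real tunnel ID.
tunnel_url "tnl_example"
# prints https://api.anthropic.com/v1/tunnels/tnl_example
```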

## Headers

- `"anthropic-version": optional string`

  The version of the Claude API you want to use.

  For details, see [versioning and version history](https://platform.claude.com/docs/en/api/versioning?sdk=http).

- `"anthropic-beta": optional array of AnthropicBeta`

  Although the header is typed as optional, this endpoint is in beta, so requests must include `mcp-tunnels-2026-06-22` in it.

  - `string`

  - `"computer-use-2024-10-22"`

  - `"computer-use-2025-01-24"`

  - `"output-128k-2025-02-19"`

  - `"mcp-client-2025-04-04"`

  - `"mcp-client-2025-11-20"`

  - `"dev-full-thinking-2025-05-14"`

  - `"interleaved-thinking-2025-05-14"`

  - `"code-execution-2025-05-22"`

  - `"context-1m-2025-08-07"`

  - `"context-management-2025-06-27"`

  - `"model-context-window-exceeded-2025-08-26"`

  - `"fast-mode-2026-02-01"`

  - `"output-300k-2026-03-24"`

  - `"user-profiles-2026-03-24"`

  - `"user-profiles-2026-08-18"`

  - `"user-profiles-2026-09-04"`

  - `"advisor-tool-2026-03-01"`

  - `"managed-agents-2026-04-01"`

  - `"dreaming-2026-04-21"`

  - `"thinking-token-count-2026-05-13"`

  - `"server-side-fallback-2026-06-01"`

  - `"server-side-fallback-2026-07-01"`

  - `"fallback-credit-2026-06-01"`

  - `"fallback-credit-2026-07-01"`

  - `"agent-memory-2026-07-22"`

  - `"mid-conversation-tool-changes-2026-07-01"`

  - `"compact-2026-01-12"`

  - `"computer-use-2025-11-24"`

  - `"mcp-tunnels-2026-06-22"`

  - `"structured-outputs-2025-11-13"`

  - `"task-budgets-2026-03-13"`

  - `"thinking-display-updates-2026-08-18"`

  - `"mid-conversation-output-config-2026-07-01"`

  - `"thinking-binding-controls-2026-08-01"`

  - `"mid-conversation-system-clear-at-2026-08-21"`

  - `"compact-2026-09-04"`

  - `"inline-tools-2026-09-15"`

  - `"mcp-client-2026-09-15"`

  - `"ce-plugins-2026-09-01"`

  - `"spend-limit-reads-2026-09-26"`

  - `"telemetry-destinations-2026-08-11"`

  - `"webhooks-2026-10-07"`

  - `"admin-user-sign-out-2026-10-08"`

  - `"message-threads-2026-08-12"`

  - `"analytics-usage-cost-2026-08-24"`

  - `"experimental-claude-tag-2026-10-21"`

  - `"admin-ip-allowlist-2026-10-22"`

  - `"ce-claude-code-managed-settings-2026-10-06"`

  - `"ce-connectors-2026-09-16"`

  - `"ce-project-tags-2026-10-09"`

  - `"efs-2026-10-01"`

  - `"google-managed-data-controls-2026-09-01"`

  - `"mcp-client-2026-11-21"`

  - `"platform-efs-attestation-2026-11-05"`

  - `"resumption-2026-10-08"`

  - `"thinking-display-titles-2026-12-01"`

  - `"user-profiles-billing-2026-10-01"`

- `"anthropic-workspace-id": optional string`

  Selects the Workspace for this request. The value is a Workspace ID (for example, `wrkspc_011CZkZaBF1tNoB5wlCeusgy`).

  Needed only for credentials that can act on more than one Workspace. A credential that belongs to a specific Workspace may omit the header; if the header is sent, its value must match that Workspace.
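The header rules above can be sketched as a small wrapper that always sends the beta header and adds `anthropic-workspace-id` only when a Workspace ID is given. The `get_tunnel` function and its arguments are hypothetical; the version value, the `Authorization` header, and the `ANTHROPIC_API_KEY` variable are taken from the Example section.

```bash
# Hypothetical wrapper (not part of the API): get_tunnel TUNNEL_ID [WORKSPACE_ID]
get_tunnel() {
  local tunnel_id="$1"
  local workspace_id="${2:-}"

  # Reuse the positional parameters as the list of curl header arguments.
  set -- \
    -H 'anthropic-version: 2026-10-21' \
    -H 'anthropic-beta: mcp-tunnels-2026-06-22' \
    -H "Authorization: Bearer $ANTHROPIC_API_KEY"

  # Send the Workspace header only when a Workspace ID was passed.
  if [ -n "$workspace_id" ]; then
    set -- "$@" -H "anthropic-workspace-id: $workspace_id"
  fi

  # --fail makes curl exit with a non-zero status on HTTP 4xx and 5xx responses.
  curl --silent --show-error --fail "$@" \
    "https://api.anthropic.com/v1/tunnels/$tunnel_id"
}
```

With a credential that belongs to one Workspace, call `get_tunnel "$TUNNEL_ID"`. With a credential that can act on several, pass the Workspace ID as the second argument.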

## Returns

- `BetaTunnel object`

  An MCP tunnel.

  - `type: "tunnel"`

  - `id: string`

    Unique identifier for the tunnel, prefixed with `tnl_`.

  - `archived_at: string or null`

    RFC 3339 datetime string indicating when the tunnel was archived. Null if it is not archived.

    format: date-time

  - `created_at: string`

    RFC 3339 datetime string indicating when the tunnel was created.

    format: date-time

  - `display_name: string or null`

    Human-readable name for the tunnel (1-255 characters). Null if unset or withheld.

  - `domain: string`

    Anthropic-assigned hostname for the tunnel. MCP server URLs whose host is a subdomain of this value are routed through the tunnel. Globally unique and never reused, even after the tunnel is archived.
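A minimal sketch of the routing rule for `domain`: extract the host from an MCP server URL and check whether it is a subdomain of the tunnel's domain. The `routes_through_tunnel` function and all hostnames are hypothetical.

```bash
# Hypothetical helper (not part of the API): routes_through_tunnel URL DOMAIN
routes_through_tunnel() {
  local host="$1"
  local domain="$2"

  host="${host#*://}"      # drop the scheme
  host="${host%%[/?#]*}"   # drop the path, query, and fragment
  host="${host##*@}"       # drop any user info
  host="${host%%:*}"       # drop the port

  # A subdomain has at least one label before ".DOMAIN".
  case "$host" in
    ?*."$domain") return 0 ;;
    *) return 1 ;;
  esac
}

# Placeholder hostnames, not real tunnel domains.
tunnel_domain="abc123.tunnel.example"
for url in "https://docs.abc123.tunnel.example/mcp" "https://xabc123.tunnel.example/mcp"; do
  if routes_through_tunnel "$url" "$tunnel_domain"; then
    echo "routed: $url"
  else
    echo "not routed: $url"
  fi
done
```

Matching on the leading dot keeps a host such as `xabc123.tunnel.example` from matching just because it ends with the same characters as the domain.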

## Example

```bash
# Requires TUNNEL_ID (tnl_...) and ANTHROPIC_API_KEY to be set in the shell.
curl "https://api.anthropic.com/v1/tunnels/$TUNNEL_ID" \
    -H 'anthropic-version: 2026-10-21' \
    -H 'anthropic-beta: mcp-tunnels-2026-06-22' \
    -H "Authorization: Bearer $ANTHROPIC_API_KEY"
```

### Response (200)

```json
{
  "id": "id",
  "archived_at": "2019-12-27T18:11:19.117Z",
  "created_at": "2019-12-27T18:11:19.117Z",
  "display_name": "display_name",
  "domain": "domain",
  "type": "tunnel"
}
```