---
title: Get Tunnel
url: https://platform.claude.com/docs/en/api/beta/organization/mcp_tunnels/retrieve
---

# Get Tunnel

**GET** `/v1/organizations/tunnels/{tunnel_id}`

**Deprecated.** This Admin API endpoint is superseded by `/v1/tunnels` on the Claude API and will be removed after a migration window. New integrations should use [`/v1/tunnels`](https://platform.claude.com/docs/en/api/beta/tunnels?sdk=http) with the `anthropic-beta: mcp-tunnels-2026-06-22` header and a WIF token carrying the `workspace:manage_tunnels` scope. Existing integrations continue to work with the `mcp-tunnels-2026-05-19` header and `org:manage_tunnels` scope during the migration window.

Retrieve a single tunnel in the caller's organization by ID.
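
The deprecation notice pairs each base path with its own beta header and scope. A minimal sketch of keeping those three values together during a migration follows; the function name `tunnel_api_settings` and the labels `legacy` and `current` are hypothetical, while the values come from the notice.

```bash
# Hypothetical helper: print "<base path> <beta header value> <scope>"
# for one API generation. The labels "legacy" and "current" are illustrative.
tunnel_api_settings() {
  case "$1" in
    legacy)  echo "/v1/organizations/tunnels mcp-tunnels-2026-05-19 org:manage_tunnels" ;;
    current) echo "/v1/tunnels mcp-tunnels-2026-06-22 workspace:manage_tunnels" ;;
    *)       echo "unknown API generation: $1" >&2; return 1 ;;
  esac
}

# Settings for the deprecated endpoint on this page.
tunnel_api_settings legacy
```

Selecting the three values as a set makes it harder to send one generation's beta header to the other generation's path.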

## Path parameters

- `tunnel_id: string`

  ID of the Tunnel.

## Headers

- `"anthropic-version": optional string`

  The version of the Claude API you want to use.

  Read more about [versioning and our version history](https://platform.claude.com/docs/en/api/versioning?sdk=http).

- `"anthropic-beta": array of AnthropicBeta`

  This endpoint is in beta: requests must send `mcp-tunnels-2026-05-19` in this header. That value is not among the named values listed below; it is passed as a plain `string`.

  - `string`

  - `"computer-use-2024-10-22"`

  - `"computer-use-2025-01-24"`

  - `"output-128k-2025-02-19"`

  - `"mcp-client-2025-04-04"`

  - `"mcp-client-2025-11-20"`

  - `"dev-full-thinking-2025-05-14"`

  - `"interleaved-thinking-2025-05-14"`

  - `"code-execution-2025-05-22"`

  - `"context-1m-2025-08-07"`

  - `"context-management-2025-06-27"`

  - `"model-context-window-exceeded-2025-08-26"`

  - `"fast-mode-2026-02-01"`

  - `"output-300k-2026-03-24"`

  - `"user-profiles-2026-03-24"`

  - `"user-profiles-2026-08-18"`

  - `"user-profiles-2026-09-04"`

  - `"advisor-tool-2026-03-01"`

  - `"managed-agents-2026-04-01"`

  - `"dreaming-2026-04-21"`

  - `"thinking-token-count-2026-05-13"`

  - `"server-side-fallback-2026-06-01"`

  - `"server-side-fallback-2026-07-01"`

  - `"fallback-credit-2026-06-01"`

  - `"fallback-credit-2026-07-01"`

  - `"agent-memory-2026-07-22"`

  - `"mid-conversation-tool-changes-2026-07-01"`

  - `"compact-2026-01-12"`

  - `"computer-use-2025-11-24"`

  - `"mcp-tunnels-2026-06-22"`

  - `"structured-outputs-2025-11-13"`

  - `"task-budgets-2026-03-13"`

  - `"thinking-display-updates-2026-08-18"`

  - `"mid-conversation-output-config-2026-07-01"`

  - `"thinking-binding-controls-2026-08-01"`

  - `"mid-conversation-system-clear-at-2026-08-21"`

  - `"compact-2026-09-04"`

  - `"inline-tools-2026-09-15"`

  - `"mcp-client-2026-09-15"`

  - `"ce-plugins-2026-09-01"`

  - `"spend-limit-reads-2026-09-26"`

  - `"telemetry-destinations-2026-08-11"`

  - `"webhooks-2026-10-07"`

  - `"admin-user-sign-out-2026-10-08"`

  - `"message-threads-2026-08-12"`

  - `"analytics-usage-cost-2026-08-24"`

  - `"experimental-claude-tag-2026-10-21"`

  - `"admin-ip-allowlist-2026-10-22"`

  - `"ce-claude-code-managed-settings-2026-10-06"`

  - `"ce-connectors-2026-09-16"`

  - `"ce-project-tags-2026-10-09"`

  - `"efs-2026-10-01"`

  - `"google-managed-data-controls-2026-09-01"`

  - `"mcp-client-2026-11-21"`

  - `"platform-efs-attestation-2026-11-05"`

  - `"resumption-2026-10-08"`

  - `"thinking-display-titles-2026-12-01"`

  - `"user-profiles-billing-2026-10-01"`

## Returns

- `BetaOrganizationTunnel object`

  - `type: "tunnel"`

    Object type. Always `tunnel` for Tunnels.

    default: tunnel

  - `id: string`

    ID of the Tunnel.

  - `archived_at: string or null`

    RFC 3339 datetime string indicating when the Tunnel was archived, or
    `null` if it is not archived.

    format: date-time

  - `created_at: string`

    RFC 3339 datetime string indicating when the Tunnel was created.

    format: date-time

  - `display_name: string or null`

    Human-readable name for the Tunnel (1–255 characters), or `null` if unset or
    withheld.

  - `domain: string`

    Anthropic-assigned hostname for the Tunnel. MCP server URLs whose host is a
    subdomain of this value are routed through the Tunnel. Globally unique and
    never reused, even after the Tunnel is archived.

  - `workspace_id: string or null`

    ID of the Workspace this Tunnel belongs to. May be `null` for a Tunnel in
    the default Workspace. A Tunnel never moves to another Workspace.
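
The routing rule for `domain` can be sketched as a client-side check on an MCP server URL. The function `routes_through_tunnel` and the `mcp` subdomain label are hypothetical. The sketch assumes that `domain` is lowercase and that the bare `domain` itself does not count as a subdomain; it approximates the rule above rather than reproducing the server's logic.

```bash
# Hypothetical helper: succeed if the host of URL $1 is a subdomain of domain $2.
# Assumptions: $2 is lowercase, and the bare domain is not a match.
routes_through_tunnel() {
  local host="${1#*://}"    # drop the scheme
  host="${host%%[/?#]*}"    # drop the path, query, and fragment
  host="${host##*@}"        # drop any userinfo
  host="${host%%:*}"        # drop the port
  host=$(printf '%s' "$host" | tr '[:upper:]' '[:lower:]')
  case "$host" in
    ?*."$2") return 0 ;;    # non-empty prefix, a dot, then the domain
    *)       return 1 ;;
  esac
}

# "mcp" is a hypothetical subdomain label.
if routes_through_tunnel "https://mcp.a1b2c3d4.tunnel.anthropic.com/sse" \
    "a1b2c3d4.tunnel.anthropic.com"; then
  echo "routed through the Tunnel"
fi
```

Matching on the dot as well as the domain keeps a host such as `xa1b2c3d4.tunnel.anthropic.com`, which merely ends with the same characters, from being treated as a subdomain.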

## Errors

In addition to the codes listed below, any method can return the general [HTTP errors](https://platform.claude.com/docs/en/api/errors?sdk=http).

Each code below is the value of `error.details.error_code` in the response body.

- `sandbox_egress_restricted` (HTTP status 403)

  The request came from a Claude sandbox with restricted network access, and such sandboxes are not allowed to make this request. Send it from outside the sandbox, or from a sandbox with unrestricted network access.
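
A caller can branch on the HTTP status together with `error.details.error_code`. The following is a minimal sketch: `error_code` and `explain_failure` are hypothetical helpers, the sample body is an assumption trimmed to the one documented field, and the `sed` extraction stands in for a real JSON parser.

```bash
# Hypothetical helper: print the "error_code" string from the JSON on stdin,
# or nothing if it is absent. Assumes the key appears at most once.
error_code() {
  tr -d '\n' | sed -nE 's/.*"error_code"[[:space:]]*:[[:space:]]*"([^"]*)".*/\1/p'
}

# Hypothetical helper: describe a failure given HTTP status $1 and body $2.
explain_failure() {
  local code
  code=$(printf '%s' "$2" | error_code)
  if [ "$1" = "403" ] && [ "$code" = "sandbox_egress_restricted" ]; then
    echo "resend from outside the restricted sandbox"
  else
    echo "general HTTP error $1"
  fi
}

# Assumed sample body containing only the documented field.
explain_failure 403 '{"error":{"details":{"error_code":"sandbox_egress_restricted"}}}'
```

Checking the code as well as the status separates this case from other 403 responses.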

## Example

```bash
# Set TUNNEL_ID and ANTHROPIC_API_KEY in the environment first.
curl "https://api.anthropic.com/v1/organizations/tunnels/$TUNNEL_ID" \
    -H 'anthropic-version: 2026-10-21' \
    -H 'anthropic-beta: mcp-tunnels-2026-05-19' \
    -H "Authorization: Bearer $ANTHROPIC_API_KEY"
```

### Response (200)

```json
{
  "id": "tnl_01Hx9Kp2RtQvMn3sWbYdLcF8",
  "archived_at": "2024-11-01T23:59:27.427722Z",
  "created_at": "2024-10-30T23:58:27.427722Z",
  "display_name": "Production",
  "domain": "a1b2c3d4.tunnel.anthropic.com",
  "type": "tunnel",
  "workspace_id": "wrkspc_01AbCdEfGhJkLmNpQrStUvWx"
}
```
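
Three fields in this response (`archived_at`, `display_name`, and `workspace_id`) may be `null`, so a caller needs a fallback for each. This is a minimal sketch: `json_field` and `summarize_tunnel` are hypothetical helpers, and the `sed` extraction assumes a flat object whose string values contain no escaped quotes.

```bash
# Hypothetical helper: print the string value of key $1 in flat JSON $2.
# Prints nothing when the value is null or the key is missing.
# Assumption: values contain no escaped double quotes.
json_field() {
  printf '%s' "$2" | tr -d '\n' |
    sed -nE "s/.*\"$1\"[[:space:]]*:[[:space:]]*\"([^\"]*)\".*/\1/p"
}

# Hypothetical helper: print a one-line summary of a Tunnel object.
summarize_tunnel() {
  local id name archived workspace state
  id=$(json_field id "$1")
  name=$(json_field display_name "$1")
  archived=$(json_field archived_at "$1")
  workspace=$(json_field workspace_id "$1")
  if [ -n "$archived" ]; then state="archived"; else state="active"; fi
  # Fall back to the ID when unnamed, and to "default" when workspace_id is null.
  printf '%s: %s, workspace %s\n' "${name:-$id}" "$state" "${workspace:-default}"
}

# Illustrative object with every nullable field set to null.
summarize_tunnel '{"id": "tnl_01Hx9Kp2RtQvMn3sWbYdLcF8", "archived_at": null, "display_name": null, "workspace_id": null}'
# prints "tnl_01Hx9Kp2RtQvMn3sWbYdLcF8: active, workspace default"
```

For production use, a full JSON parser is the safer choice, since `display_name` is free text.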