---
title: Get Tunnel Certificate
url: https://platform.claude.com/docs/en/api/beta/tunnels/certificates/retrieve
---

# Get Tunnel Certificate

**GET** `/v1/tunnels/{tunnel_id}/certificates/{certificate_id}`

The Tunnels API is in research preview. It requires the `anthropic-beta: mcp-tunnels-2026-06-22` header and may change without a deprecation period. It supersedes the Admin API endpoints at `/v1/organizations/tunnels`, which remain available during a migration window.

Fetches a tunnel certificate by ID.

## Path parameters

- `tunnel_id: string`

  ID of the tunnel (`tnl_...`).

- `certificate_id: string`

  ID of the certificate (`tcrt_...`).
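
The two path parameters are easy to swap by accident. A minimal sketch of a client-side guard follows, assuming that the documented `tnl_` and `tcrt_` prefixes are enough for a sanity check. The `certificate_url` helper and the sample IDs are hypothetical; the base URL comes from this page's `curl` request.

```bash
# Hypothetical helper: check both ID prefixes, then print the request URL.
# Assumption: only the prefix is checked; the rest of the ID format is not.
certificate_url() {
  case "$1" in
    tnl_?*) ;;
    *) echo "tunnel_id must start with tnl_" >&2; return 1 ;;
  esac
  case "$2" in
    tcrt_?*) ;;
    *) echo "certificate_id must start with tcrt_" >&2; return 1 ;;
  esac
  printf 'https://api.anthropic.com/v1/tunnels/%s/certificates/%s\n' "$1" "$2"
}

# Hypothetical IDs, for illustration only.
certificate_url tnl_example tcrt_example
```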

## Headers

- `"anthropic-version": optional string`

  The version of the Claude API you want to use.

  For details, see [versioning and version history](https://platform.claude.com/docs/en/api/versioning?sdk=http).

- `"anthropic-beta": optional array of AnthropicBeta`

  Although the header is listed as optional, this endpoint is in beta: requests must include `mcp-tunnels-2026-06-22` in it.

  - `string`

  - `"computer-use-2024-10-22"`

  - `"computer-use-2025-01-24"`

  - `"output-128k-2025-02-19"`

  - `"mcp-client-2025-04-04"`

  - `"mcp-client-2025-11-20"`

  - `"dev-full-thinking-2025-05-14"`

  - `"interleaved-thinking-2025-05-14"`

  - `"code-execution-2025-05-22"`

  - `"context-1m-2025-08-07"`

  - `"context-management-2025-06-27"`

  - `"model-context-window-exceeded-2025-08-26"`

  - `"fast-mode-2026-02-01"`

  - `"output-300k-2026-03-24"`

  - `"user-profiles-2026-03-24"`

  - `"user-profiles-2026-08-18"`

  - `"user-profiles-2026-09-04"`

  - `"advisor-tool-2026-03-01"`

  - `"managed-agents-2026-04-01"`

  - `"dreaming-2026-04-21"`

  - `"thinking-token-count-2026-05-13"`

  - `"server-side-fallback-2026-06-01"`

  - `"server-side-fallback-2026-07-01"`

  - `"fallback-credit-2026-06-01"`

  - `"fallback-credit-2026-07-01"`

  - `"agent-memory-2026-07-22"`

  - `"mid-conversation-tool-changes-2026-07-01"`

  - `"compact-2026-01-12"`

  - `"computer-use-2025-11-24"`

  - `"mcp-tunnels-2026-06-22"`

  - `"structured-outputs-2025-11-13"`

  - `"task-budgets-2026-03-13"`

  - `"thinking-display-updates-2026-08-18"`

  - `"mid-conversation-output-config-2026-07-01"`

  - `"thinking-binding-controls-2026-08-01"`

  - `"mid-conversation-system-clear-at-2026-08-21"`

  - `"compact-2026-09-04"`

  - `"inline-tools-2026-09-15"`

  - `"mcp-client-2026-09-15"`

  - `"ce-plugins-2026-09-01"`

  - `"spend-limit-reads-2026-09-26"`

  - `"telemetry-destinations-2026-08-11"`

  - `"webhooks-2026-10-07"`

  - `"admin-user-sign-out-2026-10-08"`

  - `"message-threads-2026-08-12"`

  - `"analytics-usage-cost-2026-08-24"`

  - `"experimental-claude-tag-2026-10-21"`

  - `"admin-ip-allowlist-2026-10-22"`

  - `"ce-claude-code-managed-settings-2026-10-06"`

  - `"ce-connectors-2026-09-16"`

  - `"ce-project-tags-2026-10-09"`

  - `"efs-2026-10-01"`

  - `"google-managed-data-controls-2026-09-01"`

  - `"mcp-client-2026-11-21"`

  - `"platform-efs-attestation-2026-11-05"`

  - `"resumption-2026-10-08"`

  - `"thinking-display-titles-2026-12-01"`

  - `"user-profiles-billing-2026-10-01"`

- `"anthropic-workspace-id": optional string`

  Optional header to select the Workspace for this request. The value is a Workspace ID (for example, `wrkspc_011CZkZaBF1tNoB5wlCeusgy`).

  Only needed for credentials that can act on more than one Workspace. A credential that belongs to a specific Workspace may omit it; if sent, it must match that Workspace.
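
One way to apply these rules is to always send the beta header and add the Workspace header only when an ID is configured. This is a minimal sketch: the `tunnel_headers` helper and the `WORKSPACE_ID` variable are hypothetical, and the version and `Authorization` values are copied from this page's `curl` request.

```bash
# Hypothetical helper: print one request header per line.
tunnel_headers() {
  printf '%s\n' 'anthropic-version: 2026-10-21'
  # Required while the endpoint is in beta.
  printf '%s\n' 'anthropic-beta: mcp-tunnels-2026-06-22'
  printf 'Authorization: Bearer %s\n' "$ANTHROPIC_API_KEY"
  # Assumption: WORKSPACE_ID is a hypothetical variable, set only when the
  # credential can act on more than one Workspace.
  if [ -n "${WORKSPACE_ID:-}" ]; then
    printf 'anthropic-workspace-id: %s\n' "$WORKSPACE_ID"
  fi
}
```

With curl 7.55.0 or later, `tunnel_headers | curl -H @- "$URL"` reads the headers from standard input (`$URL` is a placeholder for the request URL), which also keeps the API key out of curl's command-line arguments.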

## Returns

- `BetaTunnelCertificate object`

  A CA certificate attached to a tunnel.

  - `type: "tunnel_certificate"`

  - `id: string`

    Unique identifier for the certificate, prefixed with `tcrt_`.

  - `archived_at: string or null`

    RFC 3339 datetime string indicating when the certificate was archived, or `null` if it is still in the trusted set.

    format: date-time

  - `created_at: string`

    RFC 3339 datetime string indicating when the certificate was registered.

    format: date-time

  - `expires_at: string or null`

    RFC 3339 datetime string indicating when the certificate expires, or `null` if it does not expire.

    format: date-time

  - `fingerprint: string`

    Lowercase hex SHA-256 fingerprint of the certificate's DER encoding.

  - `tunnel_id: string`

    ID of the tunnel the certificate is registered against.
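
Because `fingerprint` is the SHA-256 hash of the DER encoding, you can compute it locally and compare it with the returned value. A minimal sketch follows, assuming GNU coreutils and a PEM file that contains exactly one certificate. The `pem_fingerprint` helper is hypothetical.

```bash
# Hypothetical helper: print the lowercase hex SHA-256 of a certificate's DER bytes.
# Assumption: the file holds a single PEM certificate and nothing else.
pem_fingerprint() {
  # Drop the BEGIN/END lines, remove any carriage returns, decode the base64
  # body to DER, hash it, and keep only the hex digest.
  sed '/^-----/d' "$1" | tr -d '\r' | base64 -d | sha256sum | cut -d ' ' -f 1
}
```

For example, run `pem_fingerprint ca.pem` (a hypothetical file name) and compare the output with `fingerprint`. Hashing the PEM text directly gives a different value, so decode it to DER first.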

## Example

```bash
# Set TUNNEL_ID, CERTIFICATE_ID, and ANTHROPIC_API_KEY before running.
curl "https://api.anthropic.com/v1/tunnels/$TUNNEL_ID/certificates/$CERTIFICATE_ID" \
    -H 'anthropic-version: 2026-10-21' \
    -H 'anthropic-beta: mcp-tunnels-2026-06-22' \
    -H "Authorization: Bearer $ANTHROPIC_API_KEY"
```

### Response (200)

```json
{
  "id": "id",
  "archived_at": "2019-12-27T18:11:19.117Z",
  "created_at": "2019-12-27T18:11:19.117Z",
  "expires_at": "2019-12-27T18:11:19.117Z",
  "fingerprint": "fingerprint",
  "tunnel_id": "tunnel_id",
  "type": "tunnel_certificate"
}
```
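
The response has no status field, but a client can derive one from `archived_at` and `expires_at`. A minimal sketch follows, assuming GNU `date` and that archival takes precedence over expiry. The `certificate_status` helper and its `archived`, `expired`, and `active` labels are hypothetical, not API values.

```bash
# Hypothetical helper: classify a certificate from its two nullable timestamps.
# Arguments: archived_at, expires_at (pass the literal string "null" for JSON null).
certificate_status() {
  if [ "$1" != null ]; then
    # Assumption: an archived certificate is reported as archived even if expired.
    echo archived
  elif [ "$2" != null ] && [ "$(date -d "$2" +%s)" -le "$(date +%s)" ]; then
    # expires_at is at or before the current time.
    echo expired
  else
    echo active
  fi
}

# Timestamps from the sample response; prints "archived".
certificate_status 2019-12-27T18:11:19.117Z 2019-12-27T18:11:19.117Z
```

`jq -r .archived_at` and `jq -r .expires_at` print `null` for a JSON null, so their output can be passed in as the two arguments.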