---
title: Get Tunnel Certificate
url: https://platform.claude.com/docs/en/api/beta/organization/mcp_tunnels/tunnel_certificates/retrieve
---

# Get Tunnel Certificate

**GET** `/v1/organizations/tunnels/{tunnel_id}/certificates/{certificate_id}`

**Deprecated.** This Admin API endpoint is superseded by `/v1/tunnels` on the Claude API and will be removed after a migration window. New integrations should use [`/v1/tunnels`](https://platform.claude.com/docs/en/api/beta/tunnels?sdk=http) with the `anthropic-beta: mcp-tunnels-2026-06-22` header and a Workload Identity Federation (WIF) token carrying the `workspace:manage_tunnels` scope. During the migration window, existing integrations continue to work with the `anthropic-beta: mcp-tunnels-2026-05-19` header and the `org:manage_tunnels` scope.

Retrieve, by its ID, a single certificate registered on a tunnel.

## Path parameters

- `tunnel_id: string`

  ID of the Tunnel.

- `certificate_id: string`

  ID of the Tunnel Certificate.

## Headers

- `"anthropic-version": optional string`

  The version of the Claude API you want to use.

  Read more about [versioning and our version history](https://platform.claude.com/docs/en/api/versioning?sdk=http).

- `"anthropic-beta": array of AnthropicBeta`

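  This endpoint is in beta: requests must send `mcp-tunnels-2026-05-19` in this header. That value is not one of the named values in this list, so it falls under the plain `string` option.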

  - `string`

  - `"computer-use-2024-10-22"`

  - `"computer-use-2025-01-24"`

  - `"output-128k-2025-02-19"`

  - `"mcp-client-2025-04-04"`

  - `"mcp-client-2025-11-20"`

  - `"dev-full-thinking-2025-05-14"`

  - `"interleaved-thinking-2025-05-14"`

  - `"code-execution-2025-05-22"`

  - `"context-1m-2025-08-07"`

  - `"context-management-2025-06-27"`

  - `"model-context-window-exceeded-2025-08-26"`

  - `"fast-mode-2026-02-01"`

  - `"output-300k-2026-03-24"`

  - `"user-profiles-2026-03-24"`

  - `"user-profiles-2026-08-18"`

  - `"user-profiles-2026-09-04"`

  - `"advisor-tool-2026-03-01"`

  - `"managed-agents-2026-04-01"`

  - `"dreaming-2026-04-21"`

  - `"thinking-token-count-2026-05-13"`

  - `"server-side-fallback-2026-06-01"`

  - `"server-side-fallback-2026-07-01"`

  - `"fallback-credit-2026-06-01"`

  - `"fallback-credit-2026-07-01"`

  - `"agent-memory-2026-07-22"`

  - `"mid-conversation-tool-changes-2026-07-01"`

  - `"compact-2026-01-12"`

  - `"computer-use-2025-11-24"`

  - `"mcp-tunnels-2026-06-22"`

  - `"structured-outputs-2025-11-13"`

  - `"task-budgets-2026-03-13"`

  - `"thinking-display-updates-2026-08-18"`

  - `"mid-conversation-output-config-2026-07-01"`

  - `"thinking-binding-controls-2026-08-01"`

  - `"mid-conversation-system-clear-at-2026-08-21"`

  - `"compact-2026-09-04"`

  - `"inline-tools-2026-09-15"`

  - `"mcp-client-2026-09-15"`

  - `"ce-plugins-2026-09-01"`

  - `"spend-limit-reads-2026-09-26"`

  - `"telemetry-destinations-2026-08-11"`

  - `"webhooks-2026-10-07"`

  - `"admin-user-sign-out-2026-10-08"`

  - `"message-threads-2026-08-12"`

  - `"analytics-usage-cost-2026-08-24"`

  - `"experimental-claude-tag-2026-10-21"`

  - `"admin-ip-allowlist-2026-10-22"`

  - `"ce-claude-code-managed-settings-2026-10-06"`

  - `"ce-connectors-2026-09-16"`

  - `"ce-project-tags-2026-10-09"`

  - `"efs-2026-10-01"`

  - `"google-managed-data-controls-2026-09-01"`

  - `"mcp-client-2026-11-21"`

  - `"platform-efs-attestation-2026-11-05"`

  - `"resumption-2026-10-08"`

  - `"thinking-display-titles-2026-12-01"`

  - `"user-profiles-billing-2026-10-01"`

## Returns

- `BetaOrganizationTunnelCertificate object`

  - `type: "tunnel_certificate"`

    Object type. Always `tunnel_certificate` for Tunnel Certificates.

    default: tunnel_certificate

  - `id: string`

    ID of the Tunnel Certificate.

  - `archived_at: string or null`

    RFC 3339 datetime string indicating when the certificate was archived, or
    `null` if it is not archived.

    format: date-time

  - `created_at: string`

    RFC 3339 datetime string indicating when the certificate was registered.

    format: date-time

  - `expires_at: string or null`

    RFC 3339 datetime string indicating when the certificate expires, or
    `null` if it does not expire.

    format: date-time

  - `fingerprint: string`

    The certificate's SHA-256 fingerprint, as a lowercase hex string.

  - `tunnel_id: string`

    ID of the Tunnel this certificate is registered on.
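
The `fingerprint` field can help confirm that a local certificate file is the one registered on the tunnel. The following is a minimal sketch, assuming the fingerprint is the SHA-256 digest of the certificate's DER encoding (the usual X.509 convention, not stated on this page) with no separators, and that GNU `base64` and `sha256sum` are available. The `pem_fingerprint` and `fingerprint_matches` helpers are hypothetical.

```bash
# Hypothetical helper: print the lowercase hex SHA-256 of the first
# certificate in a PEM file.
# Assumption: the API hashes the DER bytes, with no colon separators.
pem_fingerprint() {
  # Drop carriage returns, keep only the base64 body of the first
  # certificate, decode it to DER, then hash the decoded bytes.
  tr -d '\r' < "$1" \
    | awk '/-----BEGIN CERTIFICATE-----/ { on = 1; next }
           /-----END CERTIFICATE-----/ { exit }
           on' \
    | base64 -d \
    | sha256sum \
    | cut -d ' ' -f 1
}

# Hypothetical helper: succeed when the PEM file ($1) hashes to the
# fingerprint returned by the API ($2).
fingerprint_matches() {
  [ "$(pem_fingerprint "$1")" = "$2" ]
}
```

For example, `fingerprint_matches cert.pem "$FINGERPRINT"` exits with status 0 on a match, where `cert.pem` and `FINGERPRINT` are placeholders for your own file and the value from the response.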

## Errors

Each code below is the value of `error.details.error_code` in the response body. Like any method, this one can also return the general [HTTP errors](https://platform.claude.com/docs/en/api/errors?sdk=http).

- `sandbox_egress_restricted` (HTTP status 403)

  The request came from a Claude sandbox with restricted network access, and such sandboxes are not allowed to make this request. Send it from outside the sandbox, or from a sandbox with unrestricted network access.
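
A client can tell this error apart from other failures by reading both the HTTP status and `error.details.error_code`. The following is a minimal sketch, assuming `curl` and `jq` are installed and that `TUNNEL_ID`, `CERTIFICATE_ID`, and `ANTHROPIC_API_KEY` are set. The `describe_failure` and `get_certificate` helpers and their messages are hypothetical.

```bash
# Hypothetical helper: map an HTTP status ($1) and error code ($2) to a message.
describe_failure() {
  case "$1:$2" in
    403:sandbox_egress_restricted)
      echo "blocked by sandbox network restrictions; retry from outside the sandbox"
      ;;
    *)
      # Anything else falls under the general HTTP errors.
      echo "request failed with HTTP $1"
      ;;
  esac
}

# Hypothetical helper: print the certificate JSON on success, or a message
# on stderr with a non-zero exit status on failure.
get_certificate() {
  local body http_status error_code
  body=$(mktemp)
  # -o writes the body to a file; -w prints only the status code to stdout.
  http_status=$(curl -sS -o "$body" -w '%{http_code}' \
    "https://api.anthropic.com/v1/organizations/tunnels/$TUNNEL_ID/certificates/$CERTIFICATE_ID" \
    -H 'anthropic-version: 2026-10-21' \
    -H 'anthropic-beta: mcp-tunnels-2026-05-19' \
    -H "Authorization: Bearer $ANTHROPIC_API_KEY")
  if [ "$http_status" = 200 ]; then
    cat "$body"
    rm -f "$body"
    return 0
  fi
  # Empty when the body is not JSON or carries no error_code.
  error_code=$(jq -r '.error.details.error_code // empty' "$body" 2>/dev/null || true)
  rm -f "$body"
  describe_failure "$http_status" "$error_code" >&2
  return 1
}
```

Matching on the error code as well as the status avoids treating every 403 as a sandbox restriction.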

## Example

```bash
# Set TUNNEL_ID, CERTIFICATE_ID, and ANTHROPIC_API_KEY before running.
curl "https://api.anthropic.com/v1/organizations/tunnels/$TUNNEL_ID/certificates/$CERTIFICATE_ID" \
    -H 'anthropic-version: 2026-10-21' \
    -H 'anthropic-beta: mcp-tunnels-2026-05-19' \
    -H "Authorization: Bearer $ANTHROPIC_API_KEY"
```

### Response (200)

```json
{
  "id": "tcrt_01JmWq4ZxnBvR7tKpY2sLdH9",
  "archived_at": "2024-11-01T23:59:27.427722Z",
  "created_at": "2024-10-30T23:58:27.427722Z",
  "expires_at": "2024-10-30T23:58:27.427722Z",
  "fingerprint": "9f86d081884c7d659a2feaa0c55ad015a3bf4f1b2b0b822cd15d6c15b0f00a08",
  "tunnel_id": "tnl_01Hx9Kp2RtQvMn3sWbYdLcF8",
  "type": "tunnel_certificate"
}
```
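
The response has no status field, but the nullable `archived_at` and `expires_at` timestamps can be combined into one. The following is a minimal sketch, assuming GNU `date` is available and that archival takes precedence over expiry; the `cert_status` helper and the labels `archived`, `expired`, and `active` are hypothetical and not part of the API.

```bash
# Hypothetical helper: derive a label from archived_at ($1) and expires_at ($2).
# Pass the literal string "null" for a JSON null. An optional third argument
# sets the current time in epoch seconds.
cert_status() {
  local archived_at="$1"
  local expires_at="$2"
  local now="${3:-$(date -u +%s)}"
  # Assumption: an archived certificate is reported as archived even if expired.
  if [ "$archived_at" != null ]; then
    echo archived
  elif [ "$expires_at" != null ] &&
    [ "$(date -u -d "$expires_at" +%s)" -le "$now" ]; then
    echo expired
  else
    # Not archived, and either never expires or expires in the future.
    echo active
  fi
}

# Timestamps taken from the sample response.
cert_status "2024-11-01T23:59:27.427722Z" "2024-10-30T23:58:27.427722Z"
# archived
```

With `jq` installed, `jq -r '.archived_at'` and `jq -r '.expires_at'` print `null` for null fields, so their output can be passed to the helper directly.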