---
title: Get User
url: https://platform.claude.com/docs/en/api/beta/organization/users/retrieve
---

# Get User

**GET** `/v1/organizations/users/{user_id}`

Retrieve a member of the organization by user ID.

## Path parameters

- `user_id: string`

  ID of the User to retrieve.
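
A minimal sketch of substituting `user_id` into the path, assuming the `https://api.anthropic.com` host from the curl example on this page. The `user_url` helper and `BASE_URL` constant are hypothetical names, and the empty-ID check and percent-encoding are defensive choices rather than documented requirements.

```python
from urllib.parse import quote

# Assumption: host taken from the curl example on this page.
BASE_URL = "https://api.anthropic.com"


def user_url(user_id: str) -> str:
    """Hypothetical helper: build the Get User URL for one user ID."""
    if not user_id:
        # An empty ID would leave the path without its final segment.
        raise ValueError("user_id must be a non-empty string")
    # safe="" also encodes "/", so the ID stays a single path segment.
    segment = quote(user_id, safe="")
    return f"{BASE_URL}/v1/organizations/users/{segment}"
```

IDs made of letters, digits, and underscores pass through `quote` unchanged, so the encoding only affects unexpected input.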

## Headers

- `"anthropic-version": optional string`

  The version of the Claude API to use for this request.

  See [versioning and version history](https://platform.claude.com/docs/en/api/versioning?sdk=http) for details.

## Returns

- `BetaOrganizationUser object`

  - `type: "user"`

    Object type.

    For Users, this is always `"user"`.

    default: `"user"`

  - `id: string`

    ID of the User.

  - `added_at: string`

    RFC 3339 datetime string indicating when the User joined the Organization.

    format: date-time

  - `email: string`

    Email address of the User.

  - `name: string`

    Name of the User.

  - `role: BetaOrganizationRole`

    Organization role of the User. One of:

    - `"admin"`

    - `"billing"`

    - `"claude_code_user"`

    - `"developer"`

    - `"managed"`

    - `"membership_admin"`

    - `"owner"`

    - `"primary_owner"`

    - `"user"`
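
The fields above can be mapped onto a typed model. This is a sketch under stated assumptions: `OrganizationRole`, `OrganizationUser`, and `from_json` are hypothetical names rather than SDK types, and every listed field is assumed to be present in the response.

```python
from dataclasses import dataclass
from datetime import datetime
from enum import Enum


class OrganizationRole(str, Enum):
    """Hypothetical enum mirroring the documented role values."""

    ADMIN = "admin"
    BILLING = "billing"
    CLAUDE_CODE_USER = "claude_code_user"
    DEVELOPER = "developer"
    MANAGED = "managed"
    MEMBERSHIP_ADMIN = "membership_admin"
    OWNER = "owner"
    PRIMARY_OWNER = "primary_owner"
    USER = "user"


@dataclass(frozen=True)
class OrganizationUser:
    """Hypothetical model of a BetaOrganizationUser object."""

    id: str
    added_at: datetime
    email: str
    name: str
    role: OrganizationRole

    @classmethod
    def from_json(cls, data: dict) -> "OrganizationUser":
        # `type` is always "user" for this object, so check it instead of storing it.
        if data.get("type") != "user":
            raise ValueError(f"expected type 'user', got {data.get('type')!r}")
        # fromisoformat() accepts a trailing "Z" only from Python 3.11 onward,
        # so rewrite it as an explicit UTC offset.
        added_at = datetime.fromisoformat(data["added_at"].replace("Z", "+00:00"))
        # Assumption: all fields are present; a missing one raises KeyError.
        return cls(
            id=data["id"],
            added_at=added_at,
            email=data["email"],
            name=data["name"],
            role=OrganizationRole(data["role"]),  # ValueError on an unlisted role
        )
```

A strict enum surfaces an unlisted role immediately; a client that should tolerate one could keep `role` as a plain string instead.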

## Example

```bash
# Requires USER_ID and ANTHROPIC_API_KEY to be set in the environment.
curl "https://api.anthropic.com/v1/organizations/users/$USER_ID" \
    -H 'anthropic-version: 2026-10-21' \
    -H "Authorization: Bearer $ANTHROPIC_API_KEY"
```

### Response (200)

```json
{
  "id": "user_01WxYzAbCdEfGhJkMnPqRsTu",
  "added_at": "2024-10-30T23:58:27.427722Z",
  "email": "user@example.com",
  "name": "Jane Doe",
  "role": "admin",
  "type": "user"
}
```
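
The same request can be sketched with the Python standard library. The URL, the `anthropic-version` value, and the bearer authorization scheme are copied from the curl example; `build_request`, `get_user`, the `opener` parameter, and the 30-second timeout are illustrative assumptions, not part of an official SDK.

```python
import json
import urllib.request
from urllib.parse import quote


def build_request(user_id: str, api_key: str) -> urllib.request.Request:
    """Hypothetical helper: mirror the curl example as a GET request."""
    segment = quote(user_id, safe="")
    return urllib.request.Request(
        f"https://api.anthropic.com/v1/organizations/users/{segment}",
        headers={
            # Header values copied from the curl example.
            "anthropic-version": "2026-10-21",
            "Authorization": f"Bearer {api_key}",
        },
        method="GET",
    )


def get_user(user_id: str, api_key: str, opener=urllib.request.urlopen) -> dict:
    """Hypothetical helper: send the request and decode the JSON body.

    `opener` defaults to urlopen and can be replaced with a stub in tests.
    """
    request = build_request(user_id, api_key)
    # Assumption: 30 seconds is an acceptable timeout.
    # urlopen raises urllib.error.HTTPError for 4xx and 5xx responses.
    with opener(request, timeout=30) as response:
        return json.load(response)
```

On success, `get_user(user_id, api_key)` returns a dictionary shaped like the 200 response, so `get_user(user_id, api_key)["role"]` gives the member's role. HTTP errors propagate to the caller, since this page documents only the 200 case.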