---
title: Get Work Item
url: https://platform.claude.com/docs/en/api/beta/environments/work/retrieve
---

# Get Work Item

**GET** `/v1/environments/{environment_id}/work/{work_id}`

Retrieve the details of a single work item in a self-hosted environment.

This endpoint accepts a Claude API key. It rejects the environment key and the work item's `secret`. On [Claude Platform on AWS](https://platform.claude.com/docs/en/build-with-claude/claude-platform-on-aws?sdk=http) or [Claude Models on Google Cloud (Anthropic managed)](https://platform.claude.com/docs/en/build-with-claude/claude-models-on-google-cloud/anthropic-managed?sdk=http), use that platform's credentials instead.

## Path parameters

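- `environment_id: string`

  Identifier of the environment the work item belongs to (e.g., `env_...`).

- `work_id: string`

  Identifier of the work item to retrieve (e.g., `work_...`).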
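
The following minimal sketch shows how the two path parameters slot into the route. The function name `work_item_path` and the sample IDs are hypothetical, and it assumes both IDs are already URL-safe.

```bash
# Hypothetical helper: build the request path from the two path parameters.
work_item_path() {
  # Refuse empty IDs, which would silently produce a different path.
  if [ -z "${1:-}" ] || [ -z "${2:-}" ]; then
    echo "usage: work_item_path ENVIRONMENT_ID WORK_ID" >&2
    return 1
  fi
  # Assumption: IDs are URL-safe, so no percent-encoding is applied.
  printf '/v1/environments/%s/work/%s\n' "$1" "$2"
}

# Hypothetical IDs.
work_item_path env_example work_example
# prints /v1/environments/env_example/work/work_example
```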

## Headers

- `"anthropic-version": optional string`

  The version of the Claude API to use.

  See [API versioning](https://platform.claude.com/docs/en/api/versioning?sdk=http) for how versioning works and the version history.

- `"anthropic-beta": optional array of AnthropicBeta`

  Optional header that specifies one or more beta versions to use.

  - `string`

  - `"computer-use-2024-10-22"`

  - `"computer-use-2025-01-24"`

  - `"output-128k-2025-02-19"`

  - `"mcp-client-2025-04-04"`

  - `"mcp-client-2025-11-20"`

  - `"dev-full-thinking-2025-05-14"`

  - `"interleaved-thinking-2025-05-14"`

  - `"code-execution-2025-05-22"`

  - `"context-1m-2025-08-07"`

  - `"context-management-2025-06-27"`

  - `"model-context-window-exceeded-2025-08-26"`

  - `"fast-mode-2026-02-01"`

  - `"output-300k-2026-03-24"`

  - `"user-profiles-2026-03-24"`

  - `"user-profiles-2026-08-18"`

  - `"user-profiles-2026-09-04"`

  - `"advisor-tool-2026-03-01"`

  - `"managed-agents-2026-04-01"`

  - `"dreaming-2026-04-21"`

  - `"thinking-token-count-2026-05-13"`

  - `"server-side-fallback-2026-06-01"`

  - `"server-side-fallback-2026-07-01"`

  - `"fallback-credit-2026-06-01"`

  - `"fallback-credit-2026-07-01"`

  - `"agent-memory-2026-07-22"`

  - `"mid-conversation-tool-changes-2026-07-01"`

  - `"compact-2026-01-12"`

  - `"computer-use-2025-11-24"`

  - `"mcp-tunnels-2026-06-22"`

  - `"structured-outputs-2025-11-13"`

  - `"task-budgets-2026-03-13"`

  - `"thinking-display-updates-2026-08-18"`

  - `"mid-conversation-output-config-2026-07-01"`

  - `"thinking-binding-controls-2026-08-01"`

  - `"mid-conversation-system-clear-at-2026-08-21"`

  - `"compact-2026-09-04"`

  - `"inline-tools-2026-09-15"`

  - `"mcp-client-2026-09-15"`

  - `"ce-plugins-2026-09-01"`

  - `"spend-limit-reads-2026-09-26"`

  - `"telemetry-destinations-2026-08-11"`

  - `"webhooks-2026-10-07"`

  - `"admin-user-sign-out-2026-10-08"`

  - `"message-threads-2026-08-12"`

  - `"analytics-usage-cost-2026-08-24"`

  - `"experimental-claude-tag-2026-10-21"`

  - `"admin-ip-allowlist-2026-10-22"`

  - `"ce-claude-code-managed-settings-2026-10-06"`

  - `"ce-connectors-2026-09-16"`

  - `"ce-project-tags-2026-10-09"`

  - `"efs-2026-10-01"`

  - `"google-managed-data-controls-2026-09-01"`

  - `"mcp-client-2026-11-21"`

  - `"platform-efs-attestation-2026-11-05"`

  - `"resumption-2026-10-08"`

  - `"thinking-display-titles-2026-12-01"`

  - `"user-profiles-billing-2026-10-01"`

- `"anthropic-workspace-id": optional string`

  Optional header to select the Workspace for this request. The value is a Workspace ID (for example, `wrkspc_011CZkZaBF1tNoB5wlCeusgy`).

  Only needed for credentials that can act on more than one Workspace. A credential that belongs to a specific Workspace may omit it; if sent, it must match that Workspace.
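
One way to assemble these headers is sketched here, sending the workspace header only when a Workspace ID is set. The function name `work_headers` is hypothetical, the version value is copied from this page's curl requests, and several betas are joined with commas in a single header.

```bash
# Hypothetical helper: print one header per line.
# Arguments are the beta versions to enable (zero or more).
work_headers() {
  printf 'anthropic-version: %s\n' '2026-10-21'
  if [ "$#" -gt 0 ]; then
    # Multiple betas go in one comma-separated value.
    # The subshell keeps the IFS change from leaking to the caller.
    ( IFS=,; printf 'anthropic-beta: %s\n' "$*" )
  fi
  # Needed only for multi-Workspace credentials.
  if [ -n "${ANTHROPIC_WORKSPACE_ID:-}" ]; then
    printf 'anthropic-workspace-id: %s\n' "$ANTHROPIC_WORKSPACE_ID"
  fi
}

work_headers managed-agents-2026-04-01
```

With curl 7.55.0 or later, the output can be piped into a request using `-H @-`, which reads one header per line from standard input.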

## Returns

- `BetaSelfHostedWork object`

  A unit of work in a self-hosted environment.

  Work items are queued when a session is created or when a long-dormant session receives a new message. The environment worker polls for work to execute in a self-hosted sandbox.

  - `type: "work"`

    The type of object (always `work`)

    default: `work`

  - `id: string`

    Work identifier (e.g., `work_...`)

  - `acknowledged_at: string or null`

    RFC 3339 timestamp when the work item was acknowledged and assigned to a self-hosted sandbox

  - `created_at: string`

    RFC 3339 timestamp when the work item was created

  - `data: BetaSessionWorkData`

    The work to be performed

    - `type: "session"`

      Type of work data

    - `id: string`

      Session identifier (e.g., `session_...`)

  - `environment_id: string`

    Identifier of the environment this work item belongs to (e.g., `env_...`)

  - `latest_heartbeat_at: string or null`

    RFC 3339 timestamp of the most recent heartbeat

  - `metadata: map[string]`

    User-provided metadata key-value pairs associated with this work item

  - `secret: string or null`

    Credential payload used by the environment worker to execute this work item. May be populated when polling for work; `null` on all other retrieval paths, including this endpoint.

  - `started_at: string or null`

    RFC 3339 timestamp when work execution started

  - `state: "queued" or "starting" or "active" or 2 more`

    Current state of the work item

    - `"queued"`

    - `"starting"`

    - `"active"`

    - `"stopping"`

    - `"stopped"`

  - `stop_requested_at: string or null`

    RFC 3339 timestamp when a stop was requested

  - `stopped_at: string or null`

    RFC 3339 timestamp when work execution stopped
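
A client might use `state` to wait for a work item to stop. This is a minimal sketch; the function name `wait_until_stopped`, its arguments, and its return codes are hypothetical. It accepts any command that prints the item's current `state`.

```bash
# Hypothetical helper: wait_until_stopped MAX_TRIES DELAY_SECONDS COMMAND [ARGS...]
# Returns 0 once stopped, 1 if tries run out, 2 on failure or an unknown state.
wait_until_stopped() {
  max_tries=$1
  delay=$2
  shift 2
  while [ "$max_tries" -gt 0 ]; do
    state=$("$@") || return 2
    case "$state" in
      stopped) return 0 ;;
      queued|starting|active|stopping) ;;  # not stopped yet; check again
      *) echo "unexpected state: $state" >&2; return 2 ;;
    esac
    max_tries=$((max_tries - 1))
    sleep "$delay"
  done
  return 1
}

# `echo stopped` stands in for a real request that prints the state.
wait_until_stopped 3 0 echo stopped && echo "work item stopped"
# prints work item stopped
```

Bounding the number of tries keeps the loop from running forever if an item never leaves `queued`.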

## Errors

Each code below is the value of `error.details.error_code` in the response body. Like any method, this endpoint can also return the general [HTTP errors](https://platform.claude.com/docs/en/api/errors?sdk=http).

- `claude_code_key_creator_not_member` (HTTP status 400)

  The API key belongs to the Claude Code workspace, and the user who created it is no longer a member of the organization or of that workspace.

- `organization_on_hold` (HTTP status 400)

  Anthropic has disabled the organization for trust and safety reasons. An organization disabled for any other reason, such as billing, does not get this code. `appeal_url`, when present, is where the organization can appeal.
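
Both codes share HTTP status 400, so a client has to read `error_code` to tell them apart. A minimal sketch follows; the function name `explain_error`, its messages, and the sample body (trimmed to the documented path) are hypothetical. It matches the key by text and assumes `error_code` appears once in the body.

```bash
# Hypothetical helper: read an error body on stdin and print a short summary.
explain_error() {
  # Assumption: "error_code" appears once, on the same line as its value.
  code=$(sed -n 's/.*"error_code"[[:space:]]*:[[:space:]]*"\([^"]*\)".*/\1/p')
  case "$code" in
    claude_code_key_creator_not_member)
      echo "key creator is no longer a member" ;;
    organization_on_hold)
      echo "organization on hold; check appeal_url if present" ;;
    *)
      echo "see the general HTTP errors" ;;  # other or missing code
  esac
}

# Hypothetical body, reduced to error.details.error_code.
echo '{"error":{"details":{"error_code":"organization_on_hold"}}}' | explain_error
# prints organization on hold; check appeal_url if present
```

Where `jq` is available, `jq -r '.error.details.error_code'` reads the exact path and is more robust than text matching.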

## Example

```bash
curl "https://api.anthropic.com/v1/environments/$ENVIRONMENT_ID/work/$WORK_ID" \
    -H 'anthropic-version: 2026-10-21' \
    -H 'anthropic-beta: managed-agents-2026-04-01' \
    -H "Authorization: Bearer $ANTHROPIC_API_KEY"
```

### Response (200)

```json
{
  "id": "id",
  "acknowledged_at": "acknowledged_at",
  "created_at": "created_at",
  "data": {
    "id": "id",
    "type": "session"
  },
  "environment_id": "environment_id",
  "latest_heartbeat_at": "latest_heartbeat_at",
  "metadata": {
    "foo": "string"
  },
  "secret": "secret",
  "started_at": "started_at",
  "state": "queued",
  "stop_requested_at": "stop_requested_at",
  "stopped_at": "stopped_at",
  "type": "work"
}
```
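
Several fields are `string or null`, so a script reading this response has to handle both forms. The sketch below is one dependency-free way to do that; the function name `work_field` and the sample values are hypothetical. It assumes the key appears once in the body and that its value contains no spaces, commas, or braces.

```bash
# Hypothetical helper: print a scalar field from a response on stdin.
# Quoted strings are printed without quotes; null is printed as the text null.
# Assumption: the key appears once (not true of id or type, which data repeats).
work_field() {
  sed -n "s/.*\"$1\"[[:space:]]*:[[:space:]]*\"\{0,1\}\([^\",}[:space:]]*\).*/\1/p"
}

# Hypothetical, trimmed response for an item that is still running.
response='{"state":"active","started_at":"2026-01-01T00:00:00Z","stopped_at":null}'
printf '%s\n' "$response" | work_field state       # prints active
printf '%s\n' "$response" | work_field stopped_at  # prints null
```

A user-provided `metadata` key could share a name with a top-level field, so a JSON parser such as `jq -r '.state'` is the safer choice where available.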

## Example (Claude Platform on AWS)

```bash
curl "https://aws-external-anthropic.$AWS_REGION.api.aws/v1/environments/$ENVIRONMENT_ID/work/$WORK_ID" \
    -H 'anthropic-version: 2026-10-21' \
    -H 'anthropic-beta: managed-agents-2026-04-01' \
    --aws-sigv4 "aws:amz:$AWS_REGION:aws-external-anthropic" \
    --user "$AWS_ACCESS_KEY_ID:$AWS_SECRET_ACCESS_KEY" \
    -H "x-amz-security-token: $AWS_SESSION_TOKEN" \
    -H "anthropic-workspace-id: $ANTHROPIC_AWS_WORKSPACE_ID"
```

## Example (Google Cloud, Anthropic managed)

```bash
curl "https://claude.googleapis.com/v1/projects/$ANTHROPIC_GOOGLE_CLOUD_PROJECT/locations/global/workspaces/$ANTHROPIC_GOOGLE_CLOUD_WORKSPACE_ID/invoke/v1/environments/$ENVIRONMENT_ID/work/$WORK_ID" \
    -H 'anthropic-version: 2026-10-21' \
    -H 'anthropic-beta: managed-agents-2026-04-01' \
    -H "Authorization: Bearer $(gcloud auth application-default print-access-token)"
```
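
The three curl requests on this page end in the same path and differ in base URL and credentials. As a minimal sketch, the URL choice could be factored out like this; the base URLs and environment variables come from those requests, while the function name `work_item_url`, the platform labels, and the sample IDs are hypothetical. Authentication still has to be supplied per platform.

```bash
# Hypothetical helper: work_item_url PLATFORM ENVIRONMENT_ID WORK_ID
# The labels anthropic, aws, and gcp are hypothetical names for the three platforms.
work_item_url() {
  case "$1" in
    anthropic)
      base="https://api.anthropic.com" ;;
    aws)
      base="https://aws-external-anthropic.${AWS_REGION}.api.aws" ;;
    gcp)
      base="https://claude.googleapis.com/v1/projects/${ANTHROPIC_GOOGLE_CLOUD_PROJECT}/locations/global/workspaces/${ANTHROPIC_GOOGLE_CLOUD_WORKSPACE_ID}/invoke" ;;
    *)
      echo "unknown platform: $1" >&2
      return 1 ;;
  esac
  # The path suffix is identical on every platform.
  printf '%s/v1/environments/%s/work/%s\n' "$base" "$2" "$3"
}

# Hypothetical IDs.
work_item_url anthropic env_example work_example
# prints https://api.anthropic.com/v1/environments/env_example/work/work_example
```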