---
title: Get Workspace
url: https://platform.claude.com/docs/en/api/beta/organization/workspaces/retrieve
---

# Get Workspace

**GET** `/v1/organizations/workspaces/{workspace_id}`

Retrieves a single Workspace by its ID.

## Path parameters

- `workspace_id: string`

  ID of the Workspace.

## Headers

- `"anthropic-version": optional string`

  The version of the Claude API you want to use.

  For details, see [versioning and version history](https://platform.claude.com/docs/en/api/versioning?sdk=http).

- `"anthropic-beta": optional array of AnthropicBeta`

  Send `efs-2026-10-01` in this header to use this endpoint's beta features: additional parameters, accepted values, and response fields.

  - `string`

  - `"computer-use-2024-10-22"`

  - `"computer-use-2025-01-24"`

  - `"output-128k-2025-02-19"`

  - `"mcp-client-2025-04-04"`

  - `"mcp-client-2025-11-20"`

  - `"dev-full-thinking-2025-05-14"`

  - `"interleaved-thinking-2025-05-14"`

  - `"code-execution-2025-05-22"`

  - `"context-1m-2025-08-07"`

  - `"context-management-2025-06-27"`

  - `"model-context-window-exceeded-2025-08-26"`

  - `"fast-mode-2026-02-01"`

  - `"output-300k-2026-03-24"`

  - `"user-profiles-2026-03-24"`

  - `"user-profiles-2026-08-18"`

  - `"user-profiles-2026-09-04"`

  - `"advisor-tool-2026-03-01"`

  - `"managed-agents-2026-04-01"`

  - `"dreaming-2026-04-21"`

  - `"thinking-token-count-2026-05-13"`

  - `"server-side-fallback-2026-06-01"`

  - `"server-side-fallback-2026-07-01"`

  - `"fallback-credit-2026-06-01"`

  - `"fallback-credit-2026-07-01"`

  - `"agent-memory-2026-07-22"`

  - `"mid-conversation-tool-changes-2026-07-01"`

  - `"compact-2026-01-12"`

  - `"computer-use-2025-11-24"`

  - `"mcp-tunnels-2026-06-22"`

  - `"structured-outputs-2025-11-13"`

  - `"task-budgets-2026-03-13"`

  - `"thinking-display-updates-2026-08-18"`

  - `"mid-conversation-output-config-2026-07-01"`

  - `"thinking-binding-controls-2026-08-01"`

  - `"mid-conversation-system-clear-at-2026-08-21"`

  - `"compact-2026-09-04"`

  - `"inline-tools-2026-09-15"`

  - `"mcp-client-2026-09-15"`

  - `"ce-plugins-2026-09-01"`

  - `"spend-limit-reads-2026-09-26"`

  - `"telemetry-destinations-2026-08-11"`

  - `"webhooks-2026-10-07"`

  - `"admin-user-sign-out-2026-10-08"`

  - `"message-threads-2026-08-12"`

  - `"analytics-usage-cost-2026-08-24"`

  - `"experimental-claude-tag-2026-10-21"`

  - `"admin-ip-allowlist-2026-10-22"`

  - `"ce-claude-code-managed-settings-2026-10-06"`

  - `"ce-connectors-2026-09-16"`

  - `"ce-project-tags-2026-10-09"`

  - `"efs-2026-10-01"`

  - `"google-managed-data-controls-2026-09-01"`

  - `"mcp-client-2026-11-21"`

  - `"platform-efs-attestation-2026-11-05"`

  - `"resumption-2026-10-08"`

  - `"thinking-display-titles-2026-12-01"`

  - `"user-profiles-billing-2026-10-01"`
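
A minimal sketch of sending these headers, assuming that several beta names can be passed as one comma-separated `anthropic-beta` value. The helper names `join_betas` and `get_workspace_with_betas` are hypothetical; the URL, version, and authorization header come from the example on this page.

```bash
# Hypothetical helper: join its arguments with commas.
# Assumption: anthropic-beta accepts a comma-separated list of beta names.
join_betas() {
  (IFS=,; printf '%s' "$*")
}

# Hypothetical helper: get_workspace_with_betas WORKSPACE_ID BETA [BETA...]
get_workspace_with_betas() {
  workspace_id=$1
  shift  # the remaining arguments are beta names
  curl "https://api.anthropic.com/v1/organizations/workspaces/$workspace_id" \
      -H 'anthropic-version: 2026-10-21' \
      -H "anthropic-beta: $(join_betas "$@")" \
      -H "Authorization: Bearer $ANTHROPIC_API_KEY"
}
```

For example, `get_workspace_with_betas "$WORKSPACE_ID" efs-2026-10-01` opts in to this endpoint's beta response fields.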

## Returns

- `BetaWorkspace object`

  - `type: "workspace"`

    Object type.

    For Workspaces, this is always `"workspace"`.

    default: workspace

  - `id: string`

    ID of the Workspace.

  - `archived_at: string or null`

    RFC 3339 datetime string indicating when the Workspace was archived, or `null` if the Workspace is not archived.

    format: date-time

  - `compartment_id: string`

    Identifier for this Workspace's encryption compartment. When you configure an AWS KMS customer-managed encryption key (CMEK) that isn't bound to a user profile, reference this value in your KMS key-policy condition so the key is scoped to this compartment. On GCP and Azure, Anthropic enforces the compartment binding automatically, so you do not need to reference this value in your key configuration.

    See the CMEK integration guide for the required key configuration. Unless your organization is on Claude Platform on AWS, that configuration includes a separate value used during key validation. On Claude Platform on AWS there is no separate validation value: your organization's own key is validated against this Workspace's `compartment_id` when the key is attached. If the key policy uses the compartment condition, add this value to the condition before attaching the key.

  - `created_at: string`

    RFC 3339 datetime string indicating when the Workspace was created.

    format: date-time

  - `data_residency: BetaDataResidency`

    Data residency configuration.

    - `allowed_inference_geos: array of BetaAllowedInferenceGeo or "unrestricted"`

      Permitted inference geo values. `"unrestricted"` means all geos are allowed.

      - `Geos = array of BetaAllowedInferenceGeo`

        - `"global"`

        - `"us"`

      - `"unrestricted"`

    - `default_inference_geo: "global" or "us"`

      Default inference geo, applied when a request does not specify one.

      - `"global"`

      - `"us"`

    - `workspace_geo: "us"`

      Geographic region for Workspace data storage. Immutable after creation.

  - `display_color: string`

    Hex color code representing the Workspace in the Anthropic Console.

  - `external_key_id: string or null`

    ID of the customer-managed encryption key (CMEK) configuration to use for this Workspace. Setting this field requires CMEK to be enabled for your organization. When set, data stored for this Workspace is encrypted with the referenced key. Create key configurations with the External Keys API.

    On Claude Platform on AWS, the value for an AWS KMS key is the key's ARN, and your organization's own key must be a single-Region key in the same Region as the Workspace. If that key is outside the Workspace's AWS account, it can be attached only by updating an active Workspace. On that platform the key is validated against the Workspace when it is attached, so a key-policy problem is reported as an error on the request that attaches the key.

    This field is write-once: after a key is attached to a Workspace, it cannot be detached or replaced. To rotate key material, rotate the underlying key in your cloud KMS; the `external_key_id` stays the same.

  - `name: string`

    Name of the Workspace.

  - `tags: map[string]`

    User-defined tags as string key-value pairs. Keys may not begin with `anthropic`.

  - `user_profile_id: string or null`

    ID of the user profile attached to the Workspace, or `null` if it has none. Every inference request through a Workspace that has a user profile must name that profile.

  - `inference_data_privacy: optional BetaInferenceDataPrivacy`

    Where the Workspace's retained inference data and transcript copies go, and whether Anthropic's human review applies. The API returns this object only if you send `efs-2026-10-01` in the `anthropic-beta` header. The object includes `safeguards_storage` even if your organization doesn't have External Storage enabled. Each of the object's other fields appears only if the corresponding feature is enabled.

    - `human_review: optional BetaAnthropicHumanReview`

      The Workspace's human review setting. Human review is off only while `type` is `disabled` and Anthropic's approval remains in effect.

      - `type: "disabled" or "enabled"`

        - `"disabled"`

        - `"enabled"`

    - `safeguards_storage: optional BetaStorageMember`

      Destination of the data that Anthropic's safeguards systems retain for the Workspace. `external` sends the data to the External Storage that `external_storage_id` names. `internal` means no External Storage: the data goes to Anthropic's storage or, on a cloud provider's platform, to that provider's storage. `none` means that the organization's zero data retention applies, even if External Storage is still attached. A recent change may not have taken effect yet.

      - `BetaInternalStorage object`

        No External Storage for this purpose.

        - `type: "internal"`

          default: internal

      - `BetaExternalStorageMember object`

        The organization's External Storage that `external_storage_id` names.

        - `type: "external"`

          default: external

        - `external_storage_id: string`

          The External Storage ID, which starts with `estrg_`. Through Claude Platform on AWS, storage whose `provider_config.type` is `aws` has its bucket ARN as its ID instead: `arn:<partition>:s3:::<bucket_name>`, where `<partition>` is the partition of the bucket's region.

      - `BetaNoStorage object`

        The organization's zero data retention applies. For `safeguards_storage` only.

        - `type: "none"`

          default: none

    - `transcripts_storage: optional BetaStorageMember`

      Where copies of the Workspace's transcripts and its cases (Anthropic's safety findings about those transcripts) go. `external` sends them to the External Storage that `external_storage_id` names. `internal` means no External Storage, so no copies are made. A recent change may not have taken effect yet.
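
The same storage `type` means different things for `safeguards_storage` and `transcripts_storage`. The sketch below restates those rules as a lookup; the function name `describe_storage` and its output wording are hypothetical, and any combination not described above is treated as unexpected.

```bash
# Hypothetical helper: describe_storage FIELD TYPE [EXTERNAL_STORAGE_ID]
describe_storage() {
  case "$1:$2" in
    safeguards_storage:external|transcripts_storage:external)
      echo "External Storage ${3:-}" ;;
    safeguards_storage:internal)
      echo "Anthropic or cloud provider storage" ;;
    safeguards_storage:none)
      echo "zero data retention applies" ;;
    transcripts_storage:internal)
      echo "no copies are made" ;;
    *)
      # Includes transcripts_storage:none, since "none" is for safeguards_storage only.
      echo "unexpected combination: $1 $2" >&2
      return 1 ;;
  esac
}

describe_storage transcripts_storage internal  # prints "no copies are made"
```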

## Example

```bash
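# The anthropic-beta header is required for inference_data_privacy to appear in the response.
curl "https://api.anthropic.com/v1/organizations/workspaces/$WORKSPACE_ID" \
    -H 'anthropic-version: 2026-10-21' \
    -H 'anthropic-beta: efs-2026-10-01' \
    -H "Authorization: Bearer $ANTHROPIC_API_KEY"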
```

### Response (200)

```json
{
  "id": "wrkspc_01AbCdEfGhJkLmNpQrStUvWx",
  "archived_at": "2024-11-01T23:59:27.427722Z",
  "compartment_id": "f8a7b6c5-4d3e-4f1a-8b9c-0d1e2f3a4b5c",
  "created_at": "2024-10-30T23:58:27.427722Z",
  "data_residency": {
    "allowed_inference_geos": "unrestricted",
    "default_inference_geo": "global",
    "workspace_geo": "us"
  },
  "display_color": "#6C5BB9",
  "external_key_id": "ekey_01SDCCSbTxrXDpWc1phhtcfK",
  "name": "Workspace Name",
  "tags": {
    "env": "prod",
    "team": "platform"
  },
  "type": "workspace",
  "user_profile_id": "uprof_01SDCCSbTxrXDpWc1phhtcfK",
  "inference_data_privacy": {
    "human_review": {
      "type": "disabled"
    },
    "safeguards_storage": {
      "type": "internal"
    },
    "transcripts_storage": {
      "type": "internal"
    }
  }
}
```
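
Because `allowed_inference_geos` is either an array or the string `"unrestricted"`, a client has to handle both shapes. A minimal sketch, assuming `jq` is installed; the helper names `allowed_geos` and `geo_permitted` are hypothetical.

```bash
# Hypothetical helper: read a Workspace JSON object on stdin and print one
# allowed geo per line. Assumption: jq is available.
allowed_geos() {
  jq -r '.data_residency.allowed_inference_geos | if type == "array" then .[] else . end'
}

# Hypothetical helper: geo_permitted GEO ALLOWED [ALLOWED...]
# Succeeds if GEO is listed or the Workspace is unrestricted.
geo_permitted() {
  geo=$1
  shift
  for allowed in "$@"; do
    if [ "$allowed" = "unrestricted" ] || [ "$allowed" = "$geo" ]; then
      return 0
    fi
  done
  return 1
}
```

With the response saved to a hypothetical `workspace.json`, run `geo_permitted us $(allowed_geos < workspace.json)`. The command substitution is left unquoted on purpose so that each geo becomes a separate argument.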

## Example (Claude Platform on AWS)

```bash
curl "https://aws-external-anthropic.$AWS_REGION.api.aws/v1/organizations/workspaces/$WORKSPACE_ID" \
    -H 'anthropic-version: 2026-10-21' \
    --aws-sigv4 "aws:amz:$AWS_REGION:aws-external-anthropic" \
    --user "$AWS_ACCESS_KEY_ID:$AWS_SECRET_ACCESS_KEY" \
    -H "x-amz-security-token: $AWS_SESSION_TOKEN" \
    -H "anthropic-workspace-id: $ANTHROPIC_AWS_WORKSPACE_ID"
```
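
On this platform, `external_key_id` for an AWS KMS key is the key's ARN, so the Region and account rules for your organization's own key can be checked locally. The sketch below assumes the standard KMS key ARN layout (`arn:<partition>:kms:<region>:<account>:key/<key_id>`) and the `mrk-` prefix that AWS uses for multi-Region key IDs. The function name `check_cmek_arn` and the sample values are hypothetical, and the check does not inspect the key policy.

```bash
# Hypothetical helper: check_cmek_arn KEY_ARN WORKSPACE_REGION WORKSPACE_ACCOUNT
check_cmek_arn() {
  # Split the colon-separated ARN into the fields this check needs.
  service=$(printf '%s' "$1" | cut -d: -f3)
  key_region=$(printf '%s' "$1" | cut -d: -f4)
  key_account=$(printf '%s' "$1" | cut -d: -f5)
  resource=$(printf '%s' "$1" | cut -d: -f6)

  case "$service:$resource" in
    kms:key/mrk-*) echo "rejected: multi-Region key"; return 1 ;;
    kms:key/*) ;;  # single-Region key, continue
    *) echo "rejected: not a KMS key ARN"; return 1 ;;
  esac

  if [ "$key_region" != "$2" ]; then
    echo "rejected: key is in a different Region"
    return 1
  fi

  if [ "$key_account" != "$3" ]; then
    echo "ok: attach only by updating an active Workspace"
  else
    echo "ok"
  fi
}

# Hypothetical sample values.
check_cmek_arn \
    "arn:aws:kms:us-east-1:111122223333:key/1234abcd-12ab-34cd-56ef-1234567890ab" \
    us-east-1 111122223333  # prints "ok"
```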

## Example (Google Cloud, Anthropic managed)

```bash
curl "https://claude.googleapis.com/v1/projects/$ANTHROPIC_GOOGLE_CLOUD_PROJECT/locations/global/claudeOrganization/invoke/v1/organizations/workspaces/$WORKSPACE_ID" \
    -H 'anthropic-version: 2026-10-21' \
    -H "Authorization: Bearer $(gcloud auth application-default print-access-token)"
```
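
The three examples share the same endpoint path and use different base URLs. A minimal sketch that builds the URL for each platform; the function name `workspace_url` and the labels `anthropic`, `aws`, and `gcp` are hypothetical, and the base URLs are copied from the examples on this page.

```bash
# Hypothetical helper: workspace_url PLATFORM WORKSPACE_ID
# The platform labels are illustrative, not API values.
workspace_url() {
  case "$1" in
    anthropic) base="https://api.anthropic.com" ;;
    aws) base="https://aws-external-anthropic.$AWS_REGION.api.aws" ;;
    gcp) base="https://claude.googleapis.com/v1/projects/$ANTHROPIC_GOOGLE_CLOUD_PROJECT/locations/global/claudeOrganization/invoke" ;;
    *) echo "unknown platform: $1" >&2; return 1 ;;
  esac
  # The endpoint path is the same on every platform.
  printf '%s/v1/organizations/workspaces/%s\n' "$base" "$2"
}
```

Authentication still differs by platform, so pair the URL with the headers and flags from the matching example.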