---
title: Get Workspace Member
url: https://platform.claude.com/docs/en/api/beta/organization/workspaces/members/retrieve
---

# Get Workspace Member

**GET** `/v1/organizations/workspaces/{workspace_id}/members/{user_id}`

Retrieves a single member of a Workspace, including the role that User holds in the Workspace.

## Path parameters

- `workspace_id: string`

  ID of the Workspace.

- `user_id: string`

  ID of the User.
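
Both parameters are substituted directly into the request path. The following is a minimal sketch of that substitution. The helper name `member_url` is hypothetical, and the sketch assumes that IDs contain only URL-safe characters, as the sample IDs on this page do, so it performs no percent-encoding.

```bash
# member_url is a hypothetical helper, not part of the API.
# Assumption: IDs are URL-safe, so no percent-encoding is applied.
member_url() {
  local workspace_id="${1:-}"
  local user_id="${2:-}"

  # An empty ID would produce a malformed path, so fail early.
  if [ -z "$workspace_id" ] || [ -z "$user_id" ]; then
    echo "usage: member_url WORKSPACE_ID USER_ID" >&2
    return 1
  fi

  printf 'https://api.anthropic.com/v1/organizations/workspaces/%s/members/%s\n' \
    "$workspace_id" "$user_id"
}

# Print the URL for the sample IDs used on this page.
member_url wrkspc_01AbCdEfGhJkLmNpQrStUvWx user_01WxYzAbCdEfGhJkMnPqRsTu
```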

## Headers

- `"anthropic-version": optional string`

  The version of the Claude API you want to use.

  For details on versioning and the version history, see the [versioning documentation](https://platform.claude.com/docs/en/api/versioning?sdk=http).

## Returns

- `BetaWorkspaceMember object`

  - `type: "workspace_member"`

    Object type.

    For Workspace Members, this is always `"workspace_member"`.

    default: `"workspace_member"`

  - `user_id: string`

    ID of the User.

  - `workspace_id: string`

    ID of the Workspace.

  - `workspace_role: BetaWorkspaceRole`

    Role of the Workspace Member. One of the following values:

    - `"workspace_admin"`

    - `"workspace_billing"`

    - `"workspace_developer"`

    - `"workspace_restricted_developer"`

    - `"workspace_user"`

## Example

```bash
curl "https://api.anthropic.com/v1/organizations/workspaces/$WORKSPACE_ID/members/$USER_ID" \
    -H 'anthropic-version: 2026-10-21' \
    -H "Authorization: Bearer $ANTHROPIC_API_KEY"
```

### Response (200)

```json
{
  "type": "workspace_member",
  "user_id": "user_01WxYzAbCdEfGhJkMnPqRsTu",
  "workspace_id": "wrkspc_01AbCdEfGhJkLmNpQrStUvWx",
  "workspace_role": "workspace_admin"
}
```
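
To use the result in a script, one option is to pull `workspace_role` out of the response body. This is a minimal sketch run against the sample response above. The helper name `extract_role` is hypothetical, and the pattern assumes the flat object shape shown here, with the key and its value on the same line.

```bash
# extract_role is a hypothetical helper, not part of the API.
# It reads JSON on stdin and prints the value of "workspace_role".
# Assumption: the key and its value appear on the same line.
extract_role() {
  sed -n 's/.*"workspace_role"[[:space:]]*:[[:space:]]*"\([^"]*\)".*/\1/p'
}

# Sample response body, copied from this page.
response='{
  "type": "workspace_member",
  "user_id": "user_01WxYzAbCdEfGhJkMnPqRsTu",
  "workspace_id": "wrkspc_01AbCdEfGhJkLmNpQrStUvWx",
  "workspace_role": "workspace_admin"
}'

printf '%s\n' "$response" | extract_role
# prints: workspace_admin
```

In practice, the output of the `curl` request can be piped into `extract_role`. Pattern matching keeps the sketch free of extra dependencies, but a dedicated JSON parser such as `jq` is more robust.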