---
title: Google
url: https://platform.claude.com/docs/en/api/beta/user_profiles/providers/google
---

# Google

## Google › Data Controls

### Get Google-Managed Data Controls

**GET** `/v1/user_profiles/{user_profile_id}/providers/google/data_controls`

Get the profile's encryption keys and storage buckets for Claude on Google Cloud's Agent Platform, with each region's status.

#### Path parameters

- `user_profile_id: string`

  The ID of the user profile whose Google-managed data controls you want to retrieve (`uprof_...`).

#### Headers

- `"anthropic-version": optional string`

  The version of the Claude API you want to use.

  Read more about [versioning and our version history](https://platform.claude.com/docs/en/api/versioning?sdk=http).

- `"anthropic-beta": optional array of AnthropicBeta`

  This endpoint is in beta: requests must send `google-managed-data-controls-2026-09-01` in this header.

  - `string`

  - `"computer-use-2024-10-22"`

  - `"computer-use-2025-01-24"`

  - `"output-128k-2025-02-19"`

  - `"mcp-client-2025-04-04"`

  - `"mcp-client-2025-11-20"`

  - `"dev-full-thinking-2025-05-14"`

  - `"interleaved-thinking-2025-05-14"`

  - `"code-execution-2025-05-22"`

  - `"context-1m-2025-08-07"`

  - `"context-management-2025-06-27"`

  - `"model-context-window-exceeded-2025-08-26"`

  - `"fast-mode-2026-02-01"`

  - `"output-300k-2026-03-24"`

  - `"user-profiles-2026-03-24"`

  - `"user-profiles-2026-08-18"`

  - `"user-profiles-2026-09-04"`

  - `"advisor-tool-2026-03-01"`

  - `"managed-agents-2026-04-01"`

  - `"dreaming-2026-04-21"`

  - `"thinking-token-count-2026-05-13"`

  - `"server-side-fallback-2026-06-01"`

  - `"server-side-fallback-2026-07-01"`

  - `"fallback-credit-2026-06-01"`

  - `"fallback-credit-2026-07-01"`

  - `"agent-memory-2026-07-22"`

  - `"mid-conversation-tool-changes-2026-07-01"`

  - `"compact-2026-01-12"`

  - `"computer-use-2025-11-24"`

  - `"mcp-tunnels-2026-06-22"`

  - `"structured-outputs-2025-11-13"`

  - `"task-budgets-2026-03-13"`

  - `"thinking-display-updates-2026-08-18"`

  - `"mid-conversation-output-config-2026-07-01"`

  - `"thinking-binding-controls-2026-08-01"`

  - `"mid-conversation-system-clear-at-2026-08-21"`

  - `"compact-2026-09-04"`

  - `"inline-tools-2026-09-15"`

  - `"mcp-client-2026-09-15"`

  - `"ce-plugins-2026-09-01"`

  - `"spend-limit-reads-2026-09-26"`

  - `"telemetry-destinations-2026-08-11"`

  - `"webhooks-2026-10-07"`

  - `"admin-user-sign-out-2026-10-08"`

  - `"message-threads-2026-08-12"`

  - `"analytics-usage-cost-2026-08-24"`

  - `"experimental-claude-tag-2026-10-21"`

  - `"admin-ip-allowlist-2026-10-22"`

  - `"ce-claude-code-managed-settings-2026-10-06"`

  - `"ce-connectors-2026-09-16"`

  - `"ce-project-tags-2026-10-09"`

  - `"efs-2026-10-01"`

  - `"google-managed-data-controls-2026-09-01"`

  - `"mcp-client-2026-11-21"`

  - `"platform-efs-attestation-2026-11-05"`

  - `"resumption-2026-10-08"`

  - `"thinking-display-titles-2026-12-01"`

  - `"user-profiles-billing-2026-10-01"`

- `"anthropic-workspace-id": optional string`

  Optional header to select the Workspace for this request. The value is a Workspace ID (for example, `wrkspc_011CZkZaBF1tNoB5wlCeusgy`).

  Only needed for credentials that can act on more than one Workspace. A credential that belongs to a specific Workspace may omit it; if sent, it must match that Workspace.
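
The header rules above can be wrapped in a small helper. This is a minimal sketch, not an official client: the function name `dc_request` is hypothetical, and the version, beta, and authorization values are copied from the curl example on this page.

```bash
# Hypothetical helper: call the data_controls endpoint with the required headers.
# Usage: dc_request USER_PROFILE_ID [extra curl arguments...]
dc_request() {
  local profile_id="$1"
  shift # The remaining arguments are passed to curl unchanged.

  # Send the Workspace header only when ANTHROPIC_WORKSPACE_ID is set.
  if [ -n "${ANTHROPIC_WORKSPACE_ID:-}" ]; then
    set -- "$@" -H "anthropic-workspace-id: $ANTHROPIC_WORKSPACE_ID"
  fi

  curl "https://api.anthropic.com/v1/user_profiles/$profile_id/providers/google/data_controls" \
    -H 'anthropic-version: 2026-10-21' \
    -H 'anthropic-beta: user-profiles-2026-09-04,google-managed-data-controls-2026-09-01' \
    -H "Authorization: Bearer $ANTHROPIC_API_KEY" \
    "$@"
}
```

With this sketch, `dc_request "$USER_PROFILE_ID"` sends the GET request. A credential that belongs to a specific Workspace can leave `ANTHROPIC_WORKSPACE_ID` unset.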

#### Returns

- `BetaGoogleManagedDataControls object`

  A user profile's encryption key and storage bucket settings for Claude on Google Cloud's Agent Platform. Every user profile has one of these objects. You can read and update it, but you cannot create or delete it.

  Keys and buckets are set per region. A request's region depends on the Google endpoint it is sent to. `us` covers the US multi-region endpoint and the regional endpoint of every location whose name starts with `us-`. `eu` covers the EU multi-region endpoint and the regional endpoint of every location whose name starts with `europe-`. `sg` covers the `asia-southeast1` regional endpoint. `global` covers the global endpoint, wherever Google serves the request. Anthropic may add regions.

  - `type: "google_managed_data_controls"`

    Object type. Always `google_managed_data_controls`.

  - `bucket_label_value: string`

    The label value that every bucket set up for this profile must have. It never changes.

  - `cmek: BetaGoogleManagedCMEKControl`

    The customer-managed encryption key control: for each region, the key to use from the end customer's Google Cloud KMS.

    - `BetaGoogleManagedCMEKDisabled object`

      The control is off and has no keys.

      - `type: "disabled"`

      - `retired_keys: array of BetaGoogleManagedRetiredKey`

        Keys that a region has retired, earliest `expires_at` first.

        - `expires_at: string`

          When this entry is removed, in RFC 3339 format.

          format: date-time

        - `external_key_id: string`

          The ID of the retired External Key (`ekey_...`).

        - `region: string`

          The code of the region that retired the key.

    - `BetaGoogleManagedCMEKEnabled object`

      The control is on and has a key for at least one region.

      - `type: "enabled"`

      - `external_key_ids: map[string]`

        The ID of the External Key configured for each region (`ekey_...`), keyed by region code. A region with no key is left out.

      - `retired_keys: array of BetaGoogleManagedRetiredKey`

        Keys that a region has retired, earliest `expires_at` first.

        - `expires_at: string`

          When this entry is removed, in RFC 3339 format.

          format: date-time

        - `external_key_id: string`

          The ID of the retired External Key (`ekey_...`).

        - `region: string`

          The code of the region that retired the key.

      - `status: map[BetaGoogleManagedCMEKRegionStatus]`

        Each region's status for the control, keyed by region code. A region that is not offered to your organization may have no entry, and Anthropic may add regions.

        - `BetaGoogleManagedCMEKRegionNotConfigured object`

          No key is set for this region.

          - `type: "not_configured"`

          - `effective_external_key_id: string or null`

            The ID of the External Key that the region applies now (`ekey_...`). While a replacement key is `pending` or `failed`, this is the previous key. `null` when the region applies no key.

        - `BetaGoogleManagedCMEKRegionPending object`

          The region is validating the configured key, or the key has passed validation and the region has not yet started to apply it.

          - `type: "pending"`

          - `effective_external_key_id: string or null`

            The ID of the External Key that the region applies now (`ekey_...`). While a replacement key is `pending` or `failed`, this is the previous key. `null` when the region applies no key.

          - `error: string or null`

            Why the latest validation attempt failed. `null` when no attempt has failed.

        - `BetaGoogleManagedCMEKRegionActive object`

          The configured key passed validation, and the region applies it.

          - `type: "active"`

          - `effective_external_key_id: string or null`

            The ID of the External Key that the region applies now (`ekey_...`). While a replacement key is `pending` or `failed`, this is the previous key. `null` when the region applies no key.

          - `error: string or null`

            Why Google Cloud KMS refused the region's latest use of the key. `null` when the region has no refusal to report. A `null` does not mean that the key works.

          - `last_checked_at: string or null`

            When the region last received a successful response from Google Cloud KMS for the key, in RFC 3339 format. `null` when it has none to report.

            format: date-time

          - `validated_at: string`

            When the status last became `active`, in RFC 3339 format.

            format: date-time

        - `BetaGoogleManagedCMEKRegionFailed object`

          The region stopped retrying validation before the configured key passed. To restart validation, send a key for the region again; it can be the same key.

          - `type: "failed"`

          - `effective_external_key_id: string or null`

            The ID of the External Key that the region applies now (`ekey_...`). While a replacement key is `pending` or `failed`, this is the previous key. `null` when the region applies no key.

          - `error: string`

            Why the region cannot use the configured key.

        - `BetaGoogleManagedCMEKRegionSuspended object`

          Anthropic has withdrawn or paused its approval of customer-managed keys for this profile, so the region does not apply the control.

          - `type: "suspended"`

          - `effective_external_key_id: string or null`

            The ID of the External Key that the region applies now (`ekey_...`). While a replacement key is `pending` or `failed`, this is the previous key. `null` when the region applies no key.

  - `storage: BetaGoogleManagedStorageControl`

    The customer-owned storage control: for each region, the end customer's Cloud Storage bucket to use.

    - `BetaGoogleManagedStorageDisabled object`

      The control is off and has no buckets.

      - `type: "disabled"`

      - `retired_buckets: array of BetaGoogleManagedRetiredBucket`

        Buckets that a region has retired, earliest `expires_at` first.

        - `bucket_name: string`

          The bucket's Cloud Storage name.

        - `expires_at: string`

          When this entry is removed, in RFC 3339 format.

          format: date-time

        - `project_number: string`

          The number of the Google Cloud project that holds the bucket, in decimal.

        - `region: string`

          The code of the region that retired the bucket.

    - `BetaGoogleManagedStorageEnabled object`

      The control is on and has a bucket for at least one region.

      - `type: "enabled"`

      - `buckets: map[BetaGoogleManagedStorageBucket]`

        The bucket configured for each region, keyed by region code. A region with no bucket is left out.

        - `bucket_name: string`

          The bucket's Cloud Storage name.

        - `kms_key_name: string or null`

          The resource name of the Cloud KMS key that the bucket uses to encrypt objects by default. `null` until the region has confirmed the bucket, or when the bucket has no default key.

        - `location: string or null`

          The bucket's location, as Cloud Storage reports it. `null` until the region has confirmed the bucket.

        - `project_id: string or null`

          The ID of the project that holds the bucket. `null` until the region has confirmed the bucket.

        - `project_number: string`

          The number of the Google Cloud project that holds the bucket, in decimal.

      - `retired_buckets: array of BetaGoogleManagedRetiredBucket`

        Buckets that a region has retired, earliest `expires_at` first.

        - `bucket_name: string`

          The bucket's Cloud Storage name.

        - `expires_at: string`

          When this entry is removed, in RFC 3339 format.

          format: date-time

        - `project_number: string`

          The number of the Google Cloud project that holds the bucket, in decimal.

        - `region: string`

          The code of the region that retired the bucket.

      - `status: map[BetaGoogleManagedStorageRegionStatus]`

        Each region's status for the control, keyed by region code. A region that is not offered to your organization may have no entry, and Anthropic may add regions.

        - `BetaGoogleManagedStorageRegionNotConfigured object`

          No bucket is set for this region.

          - `type: "not_configured"`

          - `effective_bucket: BetaGoogleManagedBucketReference or null`

            The bucket that the region applies now. While a replacement bucket is `pending` or `failed`, this is the previous bucket. `null` when the region applies no bucket.

            - `bucket_name: string`

              The bucket's Cloud Storage name.

            - `project_number: string`

              The number of the Google Cloud project that holds the bucket, in decimal.

        - `BetaGoogleManagedStorageRegionPending object`

          The region is verifying the configured bucket.

          - `type: "pending"`

          - `effective_bucket: BetaGoogleManagedBucketReference or null`

            The bucket that the region applies now. While a replacement bucket is `pending` or `failed`, this is the previous bucket. `null` when the region applies no bucket.

          - `failed_checks: array of BetaGoogleManagedStorageFailedCheck`

            The checks that the latest reported verification attempt failed. Empty when none has failed.

            - `check: "label_mismatch" or "location_mismatch" or "encryption" or 8 more`

              Which check failed, such as `label_mismatch` or `grant_mismatch`. Anthropic may add values.

              - `"label_mismatch"`

              - `"location_mismatch"`

              - `"encryption"`

              - `"versioning"`

              - `"bucket_settings"`

              - `"lifecycle_rules"`

              - `"deletion_policy"`

              - `"grant_mismatch"`

              - `"kms_key_refused"`

              - `"probe_failed"`

              - `"project_not_verified"`

            - `message: string`

              What failed and, where the end customer can fix it, what to change.

            - `role: "ingest" or "read" or "maintenance" or 2 more or null`

              For a check on one of the accounts that Anthropic uses to reach the bucket, the kind of access that account has, such as `ingest`. `null` for any other check. Anthropic may add values.

              - `"ingest"`

              - `"read"`

              - `"maintenance"`

              - `"media_erasure"`

              - `"verify"`

        - `BetaGoogleManagedStorageRegionActive object`

          The configured bucket passed verification, and the region applies it.

          - `type: "active"`

          - `effective_bucket: BetaGoogleManagedBucketReference or null`

            The bucket that the region applies now. While a replacement bucket is `pending` or `failed`, this is the previous bucket. `null` when the region applies no bucket.

          - `failed_checks: array of BetaGoogleManagedStorageFailedCheck`

            The checks that the latest reported daily verification failed. Empty when it passed.

            - `check: "label_mismatch" or "location_mismatch" or "encryption" or 8 more`

              Which check failed, such as `label_mismatch` or `grant_mismatch`. Anthropic may add values.

            - `message: string`

              What failed and, where the end customer can fix it, what to change.

            - `role: "ingest" or "read" or "maintenance" or 2 more or null`

              For a check on one of the accounts that Anthropic uses to reach the bucket, the kind of access that account has, such as `ingest`. `null` for any other check. Anthropic may add values.

          - `validated_at: string`

            When the status last became `active`, in RFC 3339 format.

            format: date-time

        - `BetaGoogleManagedStorageRegionFailed object`

          The region stopped retrying verification before the configured bucket passed. To restart verification, send a bucket for the region again; it can be the same bucket.

          - `type: "failed"`

          - `effective_bucket: BetaGoogleManagedBucketReference or null`

            The bucket that the region applies now. While a replacement bucket is `pending` or `failed`, this is the previous bucket. `null` when the region applies no bucket.

          - `failed_checks: array of BetaGoogleManagedStorageFailedCheck`

            The checks that the last reported verification attempt failed.

            - `check: "label_mismatch" or "location_mismatch" or "encryption" or 8 more`

              Which check failed, such as `label_mismatch` or `grant_mismatch`. Anthropic may add values.

            - `message: string`

              What failed and, where the end customer can fix it, what to change.

            - `role: "ingest" or "read" or "maintenance" or 2 more or null`

              For a check on one of the accounts that Anthropic uses to reach the bucket, the kind of access that account has, such as `ingest`. `null` for any other check. Anthropic may add values.

        - `BetaGoogleManagedStorageRegionSuspended object`

          Anthropic has withdrawn or paused its approval of customer-owned storage for this profile, so the region does not apply the control.

          - `type: "suspended"`

          - `effective_bucket: BetaGoogleManagedBucketReference or null`

            The bucket that the region applies now. While a replacement bucket is `pending` or `failed`, this is the previous bucket. `null` when the region applies no bucket.

  - `updated_at: string`

    When an update last changed a control, or a region's status last changed, in RFC 3339 format. Three kinds of change do not update this value: a region entering or leaving `suspended`, a change to `last_checked_at` alone, and the removal of a retired entry.

    format: date-time

  - `user_profile_id: string`

    The ID of the user profile that these controls belong to (`uprof_...`).
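
The endpoint-to-region rules in the object description can be sketched as a lookup. The function name `region_for_location` is hypothetical, and the sketch assumes the caller passes `us`, `eu`, and `global` for the US multi-region, EU multi-region, and global endpoints.

```bash
# Hypothetical helper: print the region code for a Google endpoint location.
# Assumption: multi-region and global endpoints are passed as us, eu, or global.
region_for_location() {
  case "$1" in
    us | us-*) echo us ;;
    eu | europe-*) echo eu ;;
    asia-southeast1) echo sg ;;
    global) echo global ;;
    *)
      # Anthropic may add regions, so fail instead of guessing.
      echo "unmapped location: $1" >&2
      return 1
      ;;
  esac
}

region_for_location us-central1     # prints "us"
region_for_location europe-west1    # prints "eu"
region_for_location asia-southeast1 # prints "sg"
```

The resulting code is the key to look up in `external_key_ids`, `buckets`, and `status`.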

#### Example

```bash
curl "https://api.anthropic.com/v1/user_profiles/$USER_PROFILE_ID/providers/google/data_controls" \
    -H 'anthropic-version: 2026-10-21' \
    -H 'anthropic-beta: user-profiles-2026-09-04,google-managed-data-controls-2026-09-01' \
    -H "Authorization: Bearer $ANTHROPIC_API_KEY"
```

##### Response (200)

```json
{
  "bucket_label_value": "2f6d8c3a-91b4-4e57-8a0c-d5e1f7b3a924",
  "cmek": {
    "retired_keys": [
      {
        "expires_at": "2026-09-29T09:14:03Z",
        "external_key_id": "ekey_01SDCCSbTxrXDpWc1phhtcfK",
        "region": "us"
      }
    ],
    "type": "disabled"
  },
  "storage": {
    "retired_buckets": [],
    "type": "disabled"
  },
  "type": "google_managed_data_controls",
  "updated_at": "2026-08-30T09:14:03Z",
  "user_profile_id": "uprof_011CZkZCu8hGbp5mYRQgUmz9"
}
```
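
When a control is `enabled`, the response also includes a `status` entry per region. Both controls use the same five status types, so one way to handle them is a single dispatch, sketched here. The function name `next_step`, its second argument, and the action words it prints are hypothetical; the sketch assumes the caller has already extracted the values from the JSON.

```bash
# Hypothetical helper: suggest an action for one region's status.
# $1: the status "type".
# $2: "yes" if "error" is non-null (cmek) or "failed_checks" is non-empty (storage).
next_step() {
  local status_type="$1"
  local problem_reported="${2:-no}"

  case "$status_type" in
    not_configured) echo none ;; # No key or bucket is set for the region.
    pending) echo wait ;;        # The region has not applied the new setting yet.
    active)
      # An active region can still report a KMS refusal or a failed daily check.
      if [ "$problem_reported" = yes ]; then
        echo investigate
      else
        echo none
      fi
      ;;
    failed) echo resend ;;     # Retries stopped; send the key or bucket again.
    suspended) echo blocked ;; # Anthropic withdrew or paused its approval.
    *) echo review ;;          # Defensive fallback for an unrecognized type.
  esac
}

next_step failed     # prints "resend"
next_step active yes # prints "investigate"
```

To find out which key or bucket is in use, read `effective_external_key_id` or `effective_bucket` rather than the configured value, because a `pending` or `failed` replacement leaves the previous one in effect. Checking each status directly also catches `suspended`, which does not change `updated_at`.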

### Update Google-Managed Data Controls

**POST** `/v1/user_profiles/{user_profile_id}/providers/google/data_controls`

Turn a control on or off, or change the key or bucket set for a region. Controls and regions that you leave out stay as they are.
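
As a minimal sketch of a partial update, the function here turns off one control and omits the other, so the other keeps its settings. The name `disable_control` is hypothetical, and the header values are copied from the POST example on this page.

```bash
# Hypothetical helper: turn off one control and leave the other unchanged.
# Usage: disable_control USER_PROFILE_ID cmek|storage
disable_control() {
  local profile_id="$1"
  local control="$2"

  # Only the two documented controls are accepted.
  case "$control" in
    cmek | storage) ;;
    *)
      echo "control must be cmek or storage" >&2
      return 1
      ;;
  esac

  # -d makes curl send a POST. Content-Type is set for the JSON body.
  curl "https://api.anthropic.com/v1/user_profiles/$profile_id/providers/google/data_controls" \
    -H 'Content-Type: application/json' \
    -H 'anthropic-version: 2026-10-21' \
    -H 'anthropic-beta: user-profiles-2026-09-04,google-managed-data-controls-2026-09-01' \
    -H "Authorization: Bearer $ANTHROPIC_API_KEY" \
    -d "{\"$control\":{\"type\":\"disabled\"}}"
}
```

Turning a control off removes the key or bucket from every region, so `disable_control "$USER_PROFILE_ID" storage` affects all regions at once.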

#### Path parameters

- `user_profile_id: string`

  The ID of the user profile whose Google-managed data controls you want to update (`uprof_...`).

#### Headers

- `"anthropic-version": optional string`

  The version of the Claude API you want to use.

  Read more about [versioning and our version history](https://platform.claude.com/docs/en/api/versioning?sdk=http).

- `"anthropic-beta": optional array of AnthropicBeta`

  This endpoint is in beta: requests must send `google-managed-data-controls-2026-09-01` in this header.

  - `string`

  - `"computer-use-2024-10-22"`

  - `"computer-use-2025-01-24"`

  - `"output-128k-2025-02-19"`

  - `"mcp-client-2025-04-04"`

  - `"mcp-client-2025-11-20"`

  - `"dev-full-thinking-2025-05-14"`

  - `"interleaved-thinking-2025-05-14"`

  - `"code-execution-2025-05-22"`

  - `"context-1m-2025-08-07"`

  - `"context-management-2025-06-27"`

  - `"model-context-window-exceeded-2025-08-26"`

  - `"fast-mode-2026-02-01"`

  - `"output-300k-2026-03-24"`

  - `"user-profiles-2026-03-24"`

  - `"user-profiles-2026-08-18"`

  - `"user-profiles-2026-09-04"`

  - `"advisor-tool-2026-03-01"`

  - `"managed-agents-2026-04-01"`

  - `"dreaming-2026-04-21"`

  - `"thinking-token-count-2026-05-13"`

  - `"server-side-fallback-2026-06-01"`

  - `"server-side-fallback-2026-07-01"`

  - `"fallback-credit-2026-06-01"`

  - `"fallback-credit-2026-07-01"`

  - `"agent-memory-2026-07-22"`

  - `"mid-conversation-tool-changes-2026-07-01"`

  - `"compact-2026-01-12"`

  - `"computer-use-2025-11-24"`

  - `"mcp-tunnels-2026-06-22"`

  - `"structured-outputs-2025-11-13"`

  - `"task-budgets-2026-03-13"`

  - `"thinking-display-updates-2026-08-18"`

  - `"mid-conversation-output-config-2026-07-01"`

  - `"thinking-binding-controls-2026-08-01"`

  - `"mid-conversation-system-clear-at-2026-08-21"`

  - `"compact-2026-09-04"`

  - `"inline-tools-2026-09-15"`

  - `"mcp-client-2026-09-15"`

  - `"ce-plugins-2026-09-01"`

  - `"spend-limit-reads-2026-09-26"`

  - `"telemetry-destinations-2026-08-11"`

  - `"webhooks-2026-10-07"`

  - `"admin-user-sign-out-2026-10-08"`

  - `"message-threads-2026-08-12"`

  - `"analytics-usage-cost-2026-08-24"`

  - `"experimental-claude-tag-2026-10-21"`

  - `"admin-ip-allowlist-2026-10-22"`

  - `"ce-claude-code-managed-settings-2026-10-06"`

  - `"ce-connectors-2026-09-16"`

  - `"ce-project-tags-2026-10-09"`

  - `"efs-2026-10-01"`

  - `"google-managed-data-controls-2026-09-01"`

  - `"mcp-client-2026-11-21"`

  - `"platform-efs-attestation-2026-11-05"`

  - `"resumption-2026-10-08"`

  - `"thinking-display-titles-2026-12-01"`

  - `"user-profiles-billing-2026-10-01"`

- `"anthropic-workspace-id": optional string`

  Optional header to select the Workspace for this request. The value is a Workspace ID (for example, `wrkspc_011CZkZaBF1tNoB5wlCeusgy`).

  Only needed for credentials that can act on more than one Workspace. A credential that belongs to a specific Workspace may omit it; if sent, it must match that Workspace.

#### Body parameters

- `cmek: optional BetaGoogleManagedCMEKControlParams`

  The customer-managed encryption key control. Leave it out to keep the control as it is. Send `cmek`, `storage`, or both.

  - `BetaGoogleManagedCMEKDisabledParams object`

    Turns the control off and removes every region's key.

    - `type: "disabled"`

  - `BetaGoogleManagedCMEKEnabledParams object`

    Turns the control on, or changes its keys while it is on.

    - `type: "enabled"`

    - `external_key_ids: optional map[string] or null`

      The External Key to use in each region, keyed by region code, such as `us` or `eu`. An External Key ID (`ekey_...`) sets that region's key, `null` removes it, and a region you leave out keeps its key. While the control is on, at least one region must have a key.

- `storage: optional BetaGoogleManagedStorageControlParams`

  The customer-owned storage control. Leave it out to keep the control as it is. Send `cmek`, `storage`, or both.

  - `BetaGoogleManagedStorageDisabledParams object`

    Turns the control off and removes every region's bucket.

    - `type: "disabled"`

  - `BetaGoogleManagedStorageEnabledParams object`

    Turns the control on, or changes its buckets while it is on.

    - `type: "enabled"`

    - `buckets: optional map[BetaGoogleManagedBucketReference]`

      The bucket to use in each region, keyed by region code, such as `us` or `eu`. An object with `project_number` and `bucket_name` sets that region's bucket, `null` removes it, and a region you leave out keeps its bucket. A bucket can serve only one region. While the control is on, at least one region must have a bucket.

      - `bucket_name: string`

        The bucket's Cloud Storage name.

      - `project_number: string`

        The number of the Google Cloud project that holds the bucket, in decimal.
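
The set, remove, and keep rules above can be sketched as request-body builders. The names `cmek_body` and `storage_body`, the `region=value` argument format, the project number, and the bucket name are hypothetical. The sketch assumes its inputs contain no characters that need JSON escaping.

```bash
# Hypothetical helper: build a cmek update body from region=value pairs.
# A key ID sets the region's key, "null" removes it, and an omitted region keeps its key.
cmek_body() {
  local entries="" pair region value
  for pair in "$@"; do
    region="${pair%%=*}"
    value="${pair#*=}"
    # Quote key IDs as JSON strings; leave null bare.
    if [ "$value" != null ]; then
      value="\"$value\""
    fi
    entries="$entries${entries:+,}\"$region\":$value"
  done
  printf '{"cmek":{"type":"enabled","external_key_ids":{%s}}}\n' "$entries"
}

# Hypothetical helper: build a storage update body that sets one region's bucket.
# Usage: storage_body REGION PROJECT_NUMBER BUCKET_NAME
storage_body() {
  # project_number is sent as a string, as the schema requires.
  printf '{"storage":{"type":"enabled","buckets":{"%s":{"project_number":"%s","bucket_name":"%s"}}}}\n' \
    "$1" "$2" "$3"
}

# Set the us key, remove the eu key, and leave every other region as it is.
cmek_body us=ekey_01SDCCSbTxrXDpWc1phhtcfK eu=null

# Placeholder project number and bucket name.
storage_body us 123456789012 example-bucket
```

Either output can be passed to curl with `-d`. Neither builder checks that at least one region still has a key or bucket after the update; that depends on the current settings.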

#### Returns

- `BetaGoogleManagedDataControls object`

  A user profile's encryption key and storage bucket settings for Claude on Google Cloud's Agent Platform. Every user profile has one of these objects. You can read and update it, but you cannot create or delete it.

  Keys and buckets are set per region. A request's region depends on the Google endpoint it is sent to. `us` covers the US multi-region endpoint and the regional endpoint of every location whose name starts with `us-`. `eu` covers the EU multi-region endpoint and the regional endpoint of every location whose name starts with `europe-`. `sg` covers the `asia-southeast1` regional endpoint. `global` covers the global endpoint, wherever Google serves the request. Anthropic may add regions.

  - `type: "google_managed_data_controls"`

    Object type. Always `google_managed_data_controls`.

  - `bucket_label_value: string`

    The label value that every bucket set up for this profile must have. It never changes.

  - `cmek: BetaGoogleManagedCMEKControl`

    The customer-managed encryption key control: for each region, the key to use from the end customer's Google Cloud KMS.

    - `BetaGoogleManagedCMEKDisabled object`

      The control is off and has no keys.

      - `type: "disabled"`

      - `retired_keys: array of BetaGoogleManagedRetiredKey`

        Keys that a region has retired, earliest `expires_at` first.

        - `expires_at: string`

          When this entry is removed, in RFC 3339 format.

          format: date-time

        - `external_key_id: string`

          The ID of the retired External Key (`ekey_...`).

        - `region: string`

          The code of the region that retired the key.

    - `BetaGoogleManagedCMEKEnabled object`

      The control is on and has a key for at least one region.

      - `type: "enabled"`

      - `external_key_ids: map[string]`

        The ID of the External Key configured for each region (`ekey_...`), keyed by region code. A region with no key is left out.

      - `retired_keys: array of BetaGoogleManagedRetiredKey`

        Keys that a region has retired, earliest `expires_at` first.

        - `expires_at: string`

          When this entry is removed, in RFC 3339 format.

          format: date-time

        - `external_key_id: string`

          The ID of the retired External Key (`ekey_...`).

        - `region: string`

          The code of the region that retired the key.

      - `status: map[BetaGoogleManagedCMEKRegionStatus]`

        Each region's status for the control, keyed by region code. A region that is not offered to your organization may have no entry, and Anthropic may add regions.

        - `BetaGoogleManagedCMEKRegionNotConfigured object`

          No key is set for this region.

          - `type: "not_configured"`

          - `effective_external_key_id: string or null`

            The ID of the External Key that the region applies now (`ekey_...`). While a replacement key is `pending` or `failed`, this is the previous key. `null` when the region applies no key.

        - `BetaGoogleManagedCMEKRegionPending object`

          The region is validating the configured key, or the key has passed validation and the region has not yet started to apply it.

          - `type: "pending"`

          - `effective_external_key_id: string or null`

            The ID of the External Key that the region applies now (`ekey_...`). While a replacement key is `pending` or `failed`, this is the previous key. `null` when the region applies no key.

          - `error: string or null`

            Why the latest validation attempt failed. `null` when no attempt has failed.

        - `BetaGoogleManagedCMEKRegionActive object`

          The configured key passed validation, and the region applies it.

          - `type: "active"`

          - `effective_external_key_id: string or null`

            The ID of the External Key that the region applies now (`ekey_...`). While a replacement key is `pending` or `failed`, this is the previous key. `null` when the region applies no key.

          - `error: string or null`

            Why Google Cloud KMS refused the region's latest use of the key. `null` when the region has no refusal to report. A `null` does not mean that the key works.

          - `last_checked_at: string or null`

            When the region last received a successful response from Google Cloud KMS for the key, in RFC 3339 format. `null` when it has none to report.

            format: date-time

          - `validated_at: string`

            When the status last became `active`, in RFC 3339 format.

            format: date-time

        - `BetaGoogleManagedCMEKRegionFailed object`

          The region stopped retrying validation before the configured key passed. To restart validation, send a key for the region again; it can be the same key.

          - `type: "failed"`

          - `effective_external_key_id: string or null`

            The ID of the External Key that the region applies now (`ekey_...`). While a replacement key is `pending` or `failed`, this is the previous key. `null` when the region applies no key.

          - `error: string`

            Why the region cannot use the configured key.

        - `BetaGoogleManagedCMEKRegionSuspended object`

          Anthropic has withdrawn or paused its approval of customer-managed keys for this profile, so the region does not apply the control.

          - `type: "suspended"`

          - `effective_external_key_id: string or null`

            The ID of the External Key that the region applies now (`ekey_...`). While a replacement key is `pending` or `failed`, this is the previous key. `null` when the region applies no key.

  - `storage: BetaGoogleManagedStorageControl`

    The customer-owned storage control: for each region, the end customer's Cloud Storage bucket to use.

    - `BetaGoogleManagedStorageDisabled object`

      The control is off and has no buckets.

      - `type: "disabled"`

      - `retired_buckets: array of BetaGoogleManagedRetiredBucket`

        Buckets that a region has retired, earliest `expires_at` first.

        - `bucket_name: string`

          The bucket's Cloud Storage name.

        - `expires_at: string`

          When this entry is removed, in RFC 3339 format.

          format: date-time

        - `project_number: string`

          The number of the Google Cloud project that holds the bucket, in decimal.

        - `region: string`

          The code of the region that retired the bucket.

    - `BetaGoogleManagedStorageEnabled object`

      The control is on and has a bucket for at least one region.

      - `type: "enabled"`

      - `buckets: map[BetaGoogleManagedStorageBucket]`

        The bucket configured for each region, keyed by region code. A region with no bucket is left out.

        - `bucket_name: string`

          The bucket's Cloud Storage name.

        - `kms_key_name: string or null`

          The resource name of the Cloud KMS key that the bucket uses to encrypt objects by default. `null` until the region has confirmed the bucket, or when the bucket has no default key.

        - `location: string or null`

          The bucket's location, as Cloud Storage reports it. `null` until the region has confirmed the bucket.

        - `project_id: string or null`

          The ID of the project that holds the bucket. `null` until the region has confirmed the bucket.

        - `project_number: string`

          The number of the Google Cloud project that holds the bucket, in decimal.

      - `retired_buckets: array of BetaGoogleManagedRetiredBucket`

        Buckets that a region has retired, earliest `expires_at` first.

        - `bucket_name: string`

          The bucket's Cloud Storage name.

        - `expires_at: string`

          When this entry is removed, in RFC 3339 format.

          format: date-time

        - `project_number: string`

          The number of the Google Cloud project that holds the bucket, in decimal.

        - `region: string`

          The code of the region that retired the bucket.

      - `status: map[BetaGoogleManagedStorageRegionStatus]`

        Each region's status for the control, keyed by region code. A region that is not offered to your organization may have no entry, and Anthropic may add regions.

        - `BetaGoogleManagedStorageRegionNotConfigured object`

          No bucket is set for this region.

          - `type: "not_configured"`

          - `effective_bucket: BetaGoogleManagedBucketReference or null`

            The bucket that the region applies now. While a replacement bucket is `pending` or `failed`, this is the previous bucket. `null` when the region applies no bucket.

            - `bucket_name: string`

              The bucket's Cloud Storage name.

            - `project_number: string`

              The number of the Google Cloud project that holds the bucket, in decimal.

        - `BetaGoogleManagedStorageRegionPending object`

          The region is verifying the configured bucket.

          - `type: "pending"`

          - `effective_bucket: BetaGoogleManagedBucketReference or null`

            The bucket that the region applies now. While a replacement bucket is `pending` or `failed`, this is the previous bucket. `null` when the region applies no bucket.

          - `failed_checks: array of BetaGoogleManagedStorageFailedCheck`

            The checks that the latest reported verification attempt failed. Empty when none has failed.

            - `check: "label_mismatch" or "location_mismatch" or "encryption" or 8 more`

              Which check failed, such as `label_mismatch` or `grant_mismatch`. Anthropic may add values.

              - `"label_mismatch"`

              - `"location_mismatch"`

              - `"encryption"`

              - `"versioning"`

              - `"bucket_settings"`

              - `"lifecycle_rules"`

              - `"deletion_policy"`

              - `"grant_mismatch"`

              - `"kms_key_refused"`

              - `"probe_failed"`

              - `"project_not_verified"`

            - `message: string`

              What failed and, where the end customer can fix it, what to change.

            - `role: "ingest" or "read" or "maintenance" or 2 more or null`

              For a check that concerns one of the accounts Anthropic uses to reach the bucket, the kind of access that account has, such as `ingest`. `null` for any other check. Anthropic may add values.

              - `"ingest"`

              - `"read"`

              - `"maintenance"`

              - `"media_erasure"`

              - `"verify"`

        - `BetaGoogleManagedStorageRegionActive object`

          The configured bucket passed verification, and the region applies it.

          - `type: "active"`

          - `effective_bucket: BetaGoogleManagedBucketReference or null`

            The bucket that the region applies now. While a replacement bucket is `pending` or `failed`, this is the previous bucket. `null` when the region applies no bucket.

          - `failed_checks: array of BetaGoogleManagedStorageFailedCheck`

            The checks that the latest reported daily verification failed. Empty when it passed.

            - `check: "label_mismatch" or "location_mismatch" or "encryption" or 8 more`

              Which check failed, such as `label_mismatch` or `grant_mismatch`. Anthropic may add values.

            - `message: string`

              What failed and, where the end customer can fix it, what to change.

            - `role: "ingest" or "read" or "maintenance" or 2 more or null`

              For a check that concerns one of the accounts Anthropic uses to reach the bucket, the kind of access that account has, such as `ingest`. `null` for any other check. Anthropic may add values.

          - `validated_at: string`

            When the status last became `active`, in RFC 3339 format.

            format: date-time

        - `BetaGoogleManagedStorageRegionFailed object`

          The region stopped retrying verification before the configured bucket passed. To restart verification, send a bucket for the region again; it can be the same bucket.

          - `type: "failed"`

          - `effective_bucket: BetaGoogleManagedBucketReference or null`

            The bucket that the region applies now. While a replacement bucket is `pending` or `failed`, this is the previous bucket. `null` when the region applies no bucket.

          - `failed_checks: array of BetaGoogleManagedStorageFailedCheck`

            The checks that the last reported verification attempt failed.

            - `check: "label_mismatch" or "location_mismatch" or "encryption" or 8 more`

              Which check failed, such as `label_mismatch` or `grant_mismatch`. Anthropic may add values.

            - `message: string`

              What failed and, where the end customer can fix it, what to change.

            - `role: "ingest" or "read" or "maintenance" or 2 more or null`

              For a check that concerns one of the accounts Anthropic uses to reach the bucket, the kind of access that account has, such as `ingest`. `null` for any other check. Anthropic may add values.

        - `BetaGoogleManagedStorageRegionSuspended object`

          Anthropic has withdrawn or paused its approval of customer-owned storage for this profile, so the region does not apply the control.

          - `type: "suspended"`

          - `effective_bucket: BetaGoogleManagedBucketReference or null`

            The bucket that the region applies now. While a replacement bucket is `pending` or `failed`, this is the previous bucket. `null` when the region applies no bucket.

  - `updated_at: string`

    When an update last changed a control or a region's status last changed, in RFC 3339 format. This value does not change when a region enters or leaves `suspended`, when only `last_checked_at` changes, or when a retired entry is removed.

    format: date-time

  - `user_profile_id: string`

    The ID of the user profile that these controls belong to (`uprof_...`).
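
The five storage region statuses can be handled by branching on `type`. A minimal sketch, assuming `jq` is installed and the storage control is returned under the `storage` key; the helper names `storage_next_step` and `summarize_storage` and the suggested steps are hypothetical, not part of the API.

```bash
# Hypothetical helper: suggest a next step for a region's storage status `type`.
storage_next_step() {
  case "$1" in
    not_configured) echo "set a bucket for this region" ;;
    pending)        echo "wait for verification to finish" ;;
    active)         echo "no action unless failed_checks is non-empty" ;;
    failed)         echo "fix the failed checks, then send a bucket again" ;;
    suspended)      echo "the region does not apply the control" ;;
    *)              echo "unrecognized status: $1" ;;
  esac
}

# Hypothetical helper: read a response on stdin and print one line per region.
# Assumes the storage control is under `.storage`; prints nothing when it is not enabled.
# A null `effective_bucket` is shown as "-".
summarize_storage() {
  jq -r '
    .storage
    | select(.type == "enabled")
    | .status
    | to_entries[]
    | "\(.key) \(.value.type) \(.value.effective_bucket.bucket_name // "-")"
  ' | while read -r region state bucket; do
    echo "$region: $state (effective bucket: $bucket), $(storage_next_step "$state")"
  done
}
```

The sketch iterates over the keys of `status` instead of a fixed region list because Anthropic may add regions. It reports `effective_bucket` because that can differ from the configured bucket while a replacement is `pending` or `failed`.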
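
The `pending`, `active`, and `failed` storage statuses carry `failed_checks`, while `not_configured` and `suspended` do not. One way to collect the failures across regions is sketched here, assuming `jq` is installed and the storage control is under the `storage` key; `list_failed_checks` is a hypothetical name.

```bash
# Hypothetical helper: read a response on stdin and print one tab-separated line
# per failed check: region, check, role ("-" when null), message.
# Assumes the storage control is under `.storage`.
list_failed_checks() {
  jq -r '
    .storage
    | select(.type == "enabled")
    | .status
    | to_entries[]
    | .key as $region
    | (.value.failed_checks // [])[]
    | [$region, .check, (.role // "-"), .message]
    | @tsv
  '
}
```

`check` and `role` are passed through as plain strings, so values that Anthropic adds later are still printed. An `active` region can appear in the output when its latest daily verification failed.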

#### Example

```bash
curl "https://api.anthropic.com/v1/user_profiles/$USER_PROFILE_ID/providers/google/data_controls" \
    -H 'Content-Type: application/json' \
    -H 'anthropic-version: 2026-10-21' \
    -H 'anthropic-beta: user-profiles-2026-09-04,google-managed-data-controls-2026-09-01' \
    -H "Authorization: Bearer $ANTHROPIC_API_KEY" \
    -d '{
          "cmek": {
            "type": "enabled",
            "external_key_ids": {
              "us": "ekey_01SDCCSbTxrXDpWc1phhtcfK"
            }
          }
        }'
```
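
In a script, the region and key ID are usually variables. A minimal sketch of the same request with the body built by `jq`, assuming `jq` is installed and `USER_PROFILE_ID` and `ANTHROPIC_API_KEY` are set; `cmek_body` and `enable_cmek` are hypothetical names.

```bash
# Hypothetical helper: build the request body for one region ($1) and key ID ($2).
# `--arg` lets jq escape the values instead of splicing them into a string.
cmek_body() {
  jq -n --arg region "$1" --arg key "$2" \
    '{cmek: {type: "enabled", external_key_ids: {($region): $key}}}'
}

# Hypothetical helper: send the body. `-d` makes curl use POST, and `--fail`
# turns HTTP errors into a non-zero exit status.
enable_cmek() {
  curl --silent --show-error --fail \
    "https://api.anthropic.com/v1/user_profiles/$USER_PROFILE_ID/providers/google/data_controls" \
    -H 'Content-Type: application/json' \
    -H 'anthropic-version: 2026-10-21' \
    -H 'anthropic-beta: user-profiles-2026-09-04,google-managed-data-controls-2026-09-01' \
    -H "Authorization: Bearer $ANTHROPIC_API_KEY" \
    -d "$(cmek_body "$1" "$2")"
}
```

Calling `enable_cmek us ekey_01SDCCSbTxrXDpWc1phhtcfK` sends the same JSON body as the request above.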

##### Response (200)

```json
{
  "bucket_label_value": "2f6d8c3a-91b4-4e57-8a0c-d5e1f7b3a924",
  "cmek": {
    "retired_keys": [
      {
        "expires_at": "2026-09-29T09:14:03Z",
        "external_key_id": "ekey_01SDCCSbTxrXDpWc1phhtcfK",
        "region": "us"
      }
    ],
    "type": "disabled"
  },
  "storage": {
    "retired_buckets": [],
    "type": "disabled"
  },
  "type": "google_managed_data_controls",
  "updated_at": "2026-08-30T09:14:03Z",
  "user_profile_id": "uprof_011CZkZCu8hGbp5mYRQgUmz9"
}
```
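
Retired entries can be present even when a control is `disabled`, as the `cmek` object in this response shows. A sketch that lists retired keys and buckets with their expiry times, assuming `jq` is installed; `list_retired` is a hypothetical name.

```bash
# Hypothetical helper: read a response on stdin and print one tab-separated line
# per retired entry: kind, region, identifier, expires_at.
list_retired() {
  jq -r '
    ((.cmek.retired_keys // [])[] | ["key", .region, .external_key_id, .expires_at]),
    ((.storage.retired_buckets // [])[] | ["bucket", .region, .bucket_name, .expires_at])
    | @tsv
  '
}
```

Given the response above, this prints a single `key` line for region `us` that expires at `2026-09-29T09:14:03Z`, and no `bucket` lines.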
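
A region reports `pending` while it verifies a bucket, so a client may need to read the controls again before it sees `active` or `failed`. A minimal polling sketch, assuming `jq` is installed, the GET endpoint returns the same shape as this response, and `USER_PROFILE_ID` and `ANTHROPIC_API_KEY` are set. The helper names, the attempt count, and the interval are illustrative assumptions.

```bash
# Hypothetical helper: fetch the current data controls with the GET endpoint.
get_data_controls() {
  curl --silent --show-error --fail \
    "https://api.anthropic.com/v1/user_profiles/$USER_PROFILE_ID/providers/google/data_controls" \
    -H 'anthropic-version: 2026-10-21' \
    -H 'anthropic-beta: user-profiles-2026-09-04,google-managed-data-controls-2026-09-01' \
    -H "Authorization: Bearer $ANTHROPIC_API_KEY"
}

# Hypothetical helper: poll until region $1 is no longer `pending`, then print its status.
# The defaults (20 attempts, 30 seconds apart) are assumptions, not API guidance.
# Returns 0 when the status settles, 1 on timeout, 2 if a request fails.
wait_for_storage() {
  local region="$1" attempts="${2:-20}" interval="${3:-30}"
  local body state
  while [ "$attempts" -gt 0 ]; do
    body=$(get_data_controls) || return 2
    # "missing" covers a disabled control or a region with no status entry.
    state=$(printf '%s' "$body" | jq -r --arg r "$region" '.storage.status[$r].type // "missing"')
    if [ "$state" != "pending" ]; then
      echo "$state"
      return 0
    fi
    attempts=$((attempts - 1))
    sleep "$interval"
  done
  echo "pending"
  return 1
}
```

The sketch reads the region's `type` directly instead of watching `updated_at`, because a move into or out of `suspended` does not change `updated_at`.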