---
title: Google
url: https://platform.claude.com/docs/en/api/beta/organization/providers/google
---

# Google

## Google › Projects › Data Controls

### Get Google-Managed Project Data Controls

**GET** `/v1/organizations/providers/google/projects/{project_number}/data_controls`

Get a Google Cloud project's encryption keys and storage buckets for Claude on Google Cloud's Agent Platform, with each region's status.

Your organization must have proved that it owns the project.

#### Path parameters

- `project_number: string`

  The Google Cloud project's number, such as `123456789012`, not its project ID.
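
Because the path takes the number rather than the ID, a client can check the value before it builds the URL. This is a minimal sketch: `data_controls_url` is a hypothetical helper, and it assumes a valid project number contains only decimal digits.

```bash
# Hypothetical helper: print the data controls URL for a project number.
# Assumption: a project number is non-empty and contains only decimal digits.
data_controls_url() {
  case "$1" in
    '' | *[!0-9]*)
      echo "expected a project number such as 123456789012, got: $1" >&2
      return 1
      ;;
  esac
  echo "https://api.anthropic.com/v1/organizations/providers/google/projects/$1/data_controls"
}

data_controls_url 123456789012
```

If you only know the project ID, `gcloud projects describe PROJECT_ID --format="value(projectNumber)"` prints the number.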

#### Headers

- `"anthropic-version": optional string`

  The version of the Claude API you want to use.

  Read more about [versioning and our version history](https://platform.claude.com/docs/en/api/versioning?sdk=http).

- `"anthropic-beta": array of AnthropicBeta`

  This endpoint is in beta: requests must send `google-managed-data-controls-2026-09-01` in this header.

  - `string`

  - `"computer-use-2024-10-22"`

  - `"computer-use-2025-01-24"`

  - `"output-128k-2025-02-19"`

  - `"mcp-client-2025-04-04"`

  - `"mcp-client-2025-11-20"`

  - `"dev-full-thinking-2025-05-14"`

  - `"interleaved-thinking-2025-05-14"`

  - `"code-execution-2025-05-22"`

  - `"context-1m-2025-08-07"`

  - `"context-management-2025-06-27"`

  - `"model-context-window-exceeded-2025-08-26"`

  - `"fast-mode-2026-02-01"`

  - `"output-300k-2026-03-24"`

  - `"user-profiles-2026-03-24"`

  - `"user-profiles-2026-08-18"`

  - `"user-profiles-2026-09-04"`

  - `"advisor-tool-2026-03-01"`

  - `"managed-agents-2026-04-01"`

  - `"dreaming-2026-04-21"`

  - `"thinking-token-count-2026-05-13"`

  - `"server-side-fallback-2026-06-01"`

  - `"server-side-fallback-2026-07-01"`

  - `"fallback-credit-2026-06-01"`

  - `"fallback-credit-2026-07-01"`

  - `"agent-memory-2026-07-22"`

  - `"mid-conversation-tool-changes-2026-07-01"`

  - `"compact-2026-01-12"`

  - `"computer-use-2025-11-24"`

  - `"mcp-tunnels-2026-06-22"`

  - `"structured-outputs-2025-11-13"`

  - `"task-budgets-2026-03-13"`

  - `"thinking-display-updates-2026-08-18"`

  - `"mid-conversation-output-config-2026-07-01"`

  - `"thinking-binding-controls-2026-08-01"`

  - `"mid-conversation-system-clear-at-2026-08-21"`

  - `"compact-2026-09-04"`

  - `"inline-tools-2026-09-15"`

  - `"mcp-client-2026-09-15"`

  - `"ce-plugins-2026-09-01"`

  - `"spend-limit-reads-2026-09-26"`

  - `"telemetry-destinations-2026-08-11"`

  - `"webhooks-2026-10-07"`

  - `"admin-user-sign-out-2026-10-08"`

  - `"message-threads-2026-08-12"`

  - `"analytics-usage-cost-2026-08-24"`

  - `"experimental-claude-tag-2026-10-21"`

  - `"admin-ip-allowlist-2026-10-22"`

  - `"ce-claude-code-managed-settings-2026-10-06"`

  - `"ce-connectors-2026-09-16"`

  - `"ce-project-tags-2026-10-09"`

  - `"efs-2026-10-01"`

  - `"google-managed-data-controls-2026-09-01"`

  - `"mcp-client-2026-11-21"`

  - `"platform-efs-attestation-2026-11-05"`

  - `"resumption-2026-10-08"`

  - `"thinking-display-titles-2026-12-01"`

  - `"user-profiles-billing-2026-10-01"`

#### Returns

- `BetaGoogleManagedProjectDataControls object`

  A Google Cloud project's encryption key and storage bucket settings for Claude on Google Cloud's Agent Platform. Your organization has one of these objects for each Google Cloud project that it has proved it owns. You can read and update the object, but not create or delete it.

  Keys and buckets are set per region. A request's region depends on the Google endpoint it is sent to. `us` covers the US multi-region endpoint and the regional endpoint of every location whose name starts with `us-`. `eu` covers the EU multi-region endpoint and the regional endpoint of every location whose name starts with `europe-`. `sg` covers the `asia-southeast1` regional endpoint. `global` covers the global endpoint, wherever Google serves the request. Anthropic may add regions.

  - `type: "google_managed_project_data_controls"`

    Object type. Always `google_managed_project_data_controls`.

    default: google_managed_project_data_controls

  - `cmek: BetaGoogleManagedProjectCMEKControl`

    The customer-managed encryption key control: the key in your Google Cloud KMS that is set for each region. It covers the project's requests that name no user profile, and those that name a user profile with no key of its own for the project.

    - `BetaGoogleManagedProjectCMEKDisabled object`

      The control is off and has no keys.

      - `type: "disabled"`

        default: disabled

      - `retired_keys: array of BetaGoogleManagedProjectRetiredKey`

        Keys that a region has retired, earliest `expires_at` first.

        - `expires_at: string`

          When this entry is removed, in RFC 3339 format.

          format: date-time

        - `external_key_id: string`

          The ID of the retired External Key (`ekey_...`).

        - `region: string`

          The code of the region that retired the key.

    - `BetaGoogleManagedProjectCMEKEnabled object`

      The control is on and has a key for at least one region.

      - `type: "enabled"`

        default: enabled

      - `external_key_ids: map[string]`

        The ID of the External Key configured for each region (`ekey_...`), keyed by region code. A region with no key is left out.

      - `retired_keys: array of BetaGoogleManagedProjectRetiredKey`

        Keys that a region has retired, earliest `expires_at` first.

        - `expires_at: string`

          When this entry is removed, in RFC 3339 format.

          format: date-time

        - `external_key_id: string`

          The ID of the retired External Key (`ekey_...`).

        - `region: string`

          The code of the region that retired the key.

      - `status: map[BetaGoogleManagedProjectCMEKRegionStatus]`

        Each region's status for the control, keyed by region code. A region that is not offered to your organization may have no entry, and Anthropic may add regions.

        - `BetaGoogleManagedProjectCMEKRegionNotConfigured object`

          No key is set for this region.

          - `type: "not_configured"`

            default: not_configured

          - `effective_external_key_id: string or null`

            The ID of the External Key that the region applies now (`ekey_...`). While a replacement key is `pending` or `failed`, this is the previous key. `null` when the region applies no key.

        - `BetaGoogleManagedProjectCMEKRegionPending object`

          The region is validating the configured key, or the key has passed validation and the region has not started to apply it.

          - `type: "pending"`

            default: pending

          - `effective_external_key_id: string or null`

            The ID of the External Key that the region applies now (`ekey_...`). While a replacement key is `pending` or `failed`, this is the previous key. `null` when the region applies no key.

          - `error: string or null`

            Why the latest validation attempt failed. `null` when no attempt has failed.

        - `BetaGoogleManagedProjectCMEKRegionActive object`

          The configured key passed validation, and the region applies it.

          - `type: "active"`

            default: active

          - `effective_external_key_id: string or null`

            The ID of the External Key that the region applies now (`ekey_...`). While a replacement key is `pending` or `failed`, this is the previous key. `null` when the region applies no key.

          - `error: string or null`

            Why Google Cloud KMS refused the region's latest use of the key. `null` when the region has no refusal to report. A `null` does not mean that the key works.

          - `last_checked_at: string or null`

            When the region last got a successful answer from Google Cloud KMS for the key, in RFC 3339 format. `null` when it has none to report.

            format: date-time

          - `validated_at: string`

            When the status last became `active`, in RFC 3339 format.

            format: date-time

        - `BetaGoogleManagedProjectCMEKRegionFailed object`

          The region stopped retrying validation before the configured key passed. To restart validation, send the region a key again. It can be the same key.

          - `type: "failed"`

            default: failed

          - `effective_external_key_id: string or null`

            The ID of the External Key that the region applies now (`ekey_...`). While a replacement key is `pending` or `failed`, this is the previous key. `null` when the region applies no key.

          - `error: string`

            Why the region cannot use the configured key.

        - `BetaGoogleManagedProjectCMEKRegionSuspended object`

          Anthropic has withdrawn or paused its approval of customer-managed keys for this project, so the region does not apply the control.

          - `type: "suspended"`

            default: suspended

          - `effective_external_key_id: string or null`

            The ID of the External Key that the region applies now (`ekey_...`). While a replacement key is `pending` or `failed`, this is the previous key. `null` when the region applies no key.

  - `project_number: string`

    The number of the Google Cloud project that these controls belong to, in decimal.

  - `storage: BetaGoogleManagedProjectStorageControl`

    The customer-owned storage control: the Cloud Storage bucket of yours that is set for each region. It covers the project's requests that name no user profile, and those that name a user profile with no bucket of its own for the project.

    - `BetaGoogleManagedProjectStorageDisabled object`

      The control is off and has no buckets.

      - `type: "disabled"`

        default: disabled

      - `retired_buckets: array of BetaGoogleManagedProjectRetiredBucket`

        Buckets that a region has retired, earliest `expires_at` first.

        - `bucket_name: string`

          The bucket's Cloud Storage name.

        - `expires_at: string`

          When this entry is removed, in RFC 3339 format.

          format: date-time

        - `project_number: string`

          The number of the Google Cloud project that holds the bucket, in decimal.

        - `region: string`

          The code of the region that retired the bucket.

    - `BetaGoogleManagedProjectStorageEnabled object`

      The control is on and has a bucket for at least one region.

      - `type: "enabled"`

        default: enabled

      - `buckets: map[BetaGoogleManagedProjectStorageBucket]`

        The bucket configured for each region, keyed by region code. A region with no bucket is left out.

        - `bucket_name: string`

          The bucket's Cloud Storage name.

        - `kms_key_name: string or null`

          The resource name of the Cloud KMS key that the bucket encrypts objects under by default. `null` until the region has confirmed the bucket, and when the bucket has no default key.

        - `location: string or null`

          The bucket's location, as Cloud Storage reports it. `null` until the region has confirmed the bucket.

        - `project_id: string or null`

          The ID of the project that holds the bucket. `null` until the region has confirmed the bucket.

        - `project_number: string`

          The number of the Google Cloud project that holds the bucket, in decimal.

      - `retired_buckets: array of BetaGoogleManagedProjectRetiredBucket`

        Buckets that a region has retired, earliest `expires_at` first.

        - `bucket_name: string`

          The bucket's Cloud Storage name.

        - `expires_at: string`

          When this entry is removed, in RFC 3339 format.

          format: date-time

        - `project_number: string`

          The number of the Google Cloud project that holds the bucket, in decimal.

        - `region: string`

          The code of the region that retired the bucket.

      - `status: map[BetaGoogleManagedProjectStorageRegionStatus]`

        Each region's status for the control, keyed by region code. A region that is not offered to your organization may have no entry, and Anthropic may add regions.

        - `BetaGoogleManagedProjectStorageRegionNotConfigured object`

          No bucket is set for this region.

          - `type: "not_configured"`

            default: not_configured

          - `effective_bucket: BetaGoogleManagedProjectEffectiveBucket or null`

            The bucket that the region applies now. While a replacement bucket is `pending` or `failed`, this is the previous bucket. `null` when the region applies no bucket.

            - `bucket_name: string`

              The bucket's Cloud Storage name.

            - `project_number: string`

              The number of the Google Cloud project that holds the bucket, in decimal.

        - `BetaGoogleManagedProjectStorageRegionPending object`

          The region is verifying the configured bucket.

          - `type: "pending"`

            default: pending

          - `effective_bucket: BetaGoogleManagedProjectEffectiveBucket or null`

            The bucket that the region applies now. While a replacement bucket is `pending` or `failed`, this is the previous bucket. `null` when the region applies no bucket.

          - `failed_checks: array of BetaGoogleManagedProjectStorageFailedCheck`

            The checks that the latest reported verification attempt failed. Empty when none has failed.

            - `check: "bucket_settings" or "deletion_policy" or "encryption" or 8 more`

              Which check failed, such as `label_mismatch` or `grant_mismatch`. Anthropic may add values.

              - `"bucket_settings"`

              - `"deletion_policy"`

              - `"encryption"`

              - `"grant_mismatch"`

              - `"kms_key_refused"`

              - `"label_mismatch"`

              - `"lifecycle_rules"`

              - `"location_mismatch"`

              - `"probe_failed"`

              - `"project_not_verified"`

              - `"versioning"`

            - `message: string`

              What failed and, where you can fix it, what to change.

            - `role: "ingest" or "maintenance" or "media_erasure" or 2 more or null`

              When the check concerns one of the accounts that Anthropic uses to reach the bucket, the kind of access that account has, such as `ingest`. `null` for any other check. Anthropic may add values.

              - `"ingest"`

              - `"maintenance"`

              - `"media_erasure"`

              - `"read"`

              - `"verify"`

        - `BetaGoogleManagedProjectStorageRegionActive object`

          The configured bucket passed verification, and the region applies it.

          - `type: "active"`

            default: active

          - `effective_bucket: BetaGoogleManagedProjectEffectiveBucket or null`

            The bucket that the region applies now. While a replacement bucket is `pending` or `failed`, this is the previous bucket. `null` when the region applies no bucket.

          - `failed_checks: array of BetaGoogleManagedProjectStorageFailedCheck`

            The checks that the latest reported daily verification failed. Empty when it passed.

            - `check: "bucket_settings" or "deletion_policy" or "encryption" or 8 more`

              Which check failed, such as `label_mismatch` or `grant_mismatch`. Anthropic may add values.

            - `message: string`

              What failed and, where you can fix it, what to change.

            - `role: "ingest" or "maintenance" or "media_erasure" or 2 more or null`

              When the check concerns one of the accounts that Anthropic uses to reach the bucket, the kind of access that account has, such as `ingest`. `null` for any other check. Anthropic may add values.

          - `validated_at: string`

            When the status last became `active`, in RFC 3339 format.

            format: date-time

        - `BetaGoogleManagedProjectStorageRegionFailed object`

          The region stopped retrying verification before the configured bucket passed. To restart verification, send the region a bucket again. It can be the same bucket.

          - `type: "failed"`

            default: failed

          - `effective_bucket: BetaGoogleManagedProjectEffectiveBucket or null`

            The bucket that the region applies now. While a replacement bucket is `pending` or `failed`, this is the previous bucket. `null` when the region applies no bucket.

          - `failed_checks: array of BetaGoogleManagedProjectStorageFailedCheck`

            The checks that the last reported verification attempt failed.

            - `check: "bucket_settings" or "deletion_policy" or "encryption" or 8 more`

              Which check failed, such as `label_mismatch` or `grant_mismatch`. Anthropic may add values.

            - `message: string`

              What failed and, where you can fix it, what to change.

            - `role: "ingest" or "maintenance" or "media_erasure" or 2 more or null`

              When the check concerns one of the accounts that Anthropic uses to reach the bucket, the kind of access that account has, such as `ingest`. `null` for any other check. Anthropic may add values.

        - `BetaGoogleManagedProjectStorageRegionSuspended object`

          Anthropic has withdrawn or paused its approval of customer-owned storage for this project, so the region does not apply the control.

          - `type: "suspended"`

            default: suspended

          - `effective_bucket: BetaGoogleManagedProjectEffectiveBucket or null`

            The bucket that the region applies now. While a replacement bucket is `pending` or `failed`, this is the previous bucket. `null` when the region applies no bucket.

  - `updated_at: string`

    When an update last changed a control, or a region's status last changed, in RFC 3339 format. This value does not change when a region enters or leaves `suspended`, when only `last_checked_at` changes, or when a retired entry is removed.

    format: date-time
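
The endpoint-to-region rule described for this object can be sketched as a lookup, which is useful for finding the `status` entry that applies to a request. `region_for_location` is a hypothetical helper, and passing `us` or `eu` to stand for the multi-region endpoints is an assumption made for this sketch.

```bash
# Hypothetical helper: print the region code for a Google endpoint location.
# Assumption: the inputs "us" and "eu" stand for the multi-region endpoints.
region_for_location() {
  case "$1" in
    us | us-*) echo us ;;
    eu | europe-*) echo eu ;;
    asia-southeast1) echo sg ;;
    global) echo global ;;
    *) return 1 ;;  # Not covered by the regions listed on this page.
  esac
}

region_for_location europe-west1  # prints eu
```

The fallback returns a failure instead of guessing, because Anthropic may add regions.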

#### Example

```bash
curl "https://api.anthropic.com/v1/organizations/providers/google/projects/$PROJECT_NUMBER/data_controls" \
    -H 'anthropic-version: 2026-10-21' \
    -H 'anthropic-beta: google-managed-data-controls-2026-09-01' \
    -H "Authorization: Bearer $ANTHROPIC_API_KEY"
```

##### Response (200)

```json
{
  "cmek": {
    "retired_keys": [
      {
        "expires_at": "2019-12-27T18:11:19.117Z",
        "external_key_id": "ekey_01SDCCSbTxrXDpWc1phhtcfK",
        "region": "us"
      }
    ],
    "type": "disabled"
  },
  "project_number": "123456789012",
  "storage": {
    "retired_buckets": [
      {
        "bucket_name": "bucket_name",
        "expires_at": "2019-12-27T18:11:19.117Z",
        "project_number": "project_number",
        "region": "us"
      }
    ],
    "type": "disabled"
  },
  "type": "google_managed_project_data_controls",
  "updated_at": "2019-12-27T18:11:19.117Z"
}
```
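
In this sample both controls are `disabled`, so neither has a `status` map. When a control is `enabled`, a client might branch on each region's status `type` as in the sketch below. `next_step` is a hypothetical helper, and its messages are suggestions drawn from the status descriptions rather than API output.

```bash
# Hypothetical helper: suggest a next step for a region's status type.
# The messages are illustrative and are not returned by the API.
next_step() {
  case "$1" in
    not_configured) echo "nothing set: send a key or bucket if the region needs one" ;;
    pending) echo "wait: read the controls again later" ;;
    active) echo "applied: still review error or failed_checks" ;;
    failed) echo "retry: fix the cause, then send the key or bucket again" ;;
    suspended) echo "not applied: approval is withdrawn or paused" ;;
    *) echo "unknown status: $1" ;;  # Tolerate values this sketch does not know.
  esac
}

next_step failed
```

With `jq` installed, a filter such as `jq -r '.cmek.status // {} | to_entries[] | "\(.key) \(.value.type)"'` lists each region and its status type from a response, and prints nothing when the control is `disabled`.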

### Update Google-Managed Project Data Controls

**POST** `/v1/organizations/providers/google/projects/{project_number}/data_controls`

Turn a control on or off, or change the key or bucket set for a region. Controls and regions that you leave out stay as they are.

Your organization must have proved that it owns the project. Only one organization at a time can have controls turned on for a project.
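
For a single region of a control that stays on, the partial-update rule can be modeled as a three-way choice, using the `null` convention from the body parameters. `key_after_update` and the `omitted` marker are hypothetical names for this sketch, and the key IDs are placeholders.

```bash
# Hypothetical model of the key configured for one region after an update.
# $1: the key configured now. $2: what the request sends for the region.
# "omitted" is a marker for this sketch only; it is not an API value.
key_after_update() {
  case "$2" in
    omitted) echo "$1" ;;  # Region left out: the key is kept.
    null) echo "" ;;       # null sent: the key is removed.
    *) echo "$2" ;;        # Key ID sent: it becomes the configured key.
  esac
}

key_after_update ekey_old omitted   # prints ekey_old
key_after_update ekey_old ekey_new  # prints ekey_new
```

This models the configured key only. The region keeps applying the previous key while a replacement is `pending` or `failed`.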

**Requires a credential that identifies a user or a service account**: an OAuth access token with the `org:admin` scope, or an organization-scoped API key that belongs to a user or service account whose organization role can update these controls. The `admin`, `owner`, and `primary_owner` roles can update them. A request made with an Admin API key gets a `403` error.
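
The credential rule can be sketched as a local pre-check. `can_update_controls` and the credential labels (`oauth`, `org_api_key`, `admin_api_key`) are hypothetical names, and the sketch checks for the three roles named above. The API remains the authority on what it accepts.

```bash
# Hypothetical pre-check: succeed if the credential should be able to update the controls.
# $1: a credential label made up for this sketch.
# $2: space-separated scopes for "oauth", or the organization role for "org_api_key".
can_update_controls() {
  case "$1" in
    oauth)
      case " $2 " in *" org:admin "*) return 0 ;; esac
      ;;
    org_api_key)
      # These three roles can update the controls.
      case "$2" in admin | owner | primary_owner) return 0 ;; esac
      ;;
  esac
  return 1  # No match in this sketch. An Admin API key gets a 403 error.
}

can_update_controls admin_api_key "" || echo "expect a 403"  # prints expect a 403
```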

#### Path parameters

- `project_number: string`

  The Google Cloud project's number, such as `123456789012`, not its project ID.

#### Headers

- `"anthropic-version": optional string`

  The version of the Claude API you want to use.

  Read more about [versioning and our version history](https://platform.claude.com/docs/en/api/versioning?sdk=http).

- `"anthropic-beta": array of AnthropicBeta`

  This endpoint is in beta: requests must send `google-managed-data-controls-2026-09-01` in this header.

  - `string`

  - `"computer-use-2024-10-22"`

  - `"computer-use-2025-01-24"`

  - `"output-128k-2025-02-19"`

  - `"mcp-client-2025-04-04"`

  - `"mcp-client-2025-11-20"`

  - `"dev-full-thinking-2025-05-14"`

  - `"interleaved-thinking-2025-05-14"`

  - `"code-execution-2025-05-22"`

  - `"context-1m-2025-08-07"`

  - `"context-management-2025-06-27"`

  - `"model-context-window-exceeded-2025-08-26"`

  - `"fast-mode-2026-02-01"`

  - `"output-300k-2026-03-24"`

  - `"user-profiles-2026-03-24"`

  - `"user-profiles-2026-08-18"`

  - `"user-profiles-2026-09-04"`

  - `"advisor-tool-2026-03-01"`

  - `"managed-agents-2026-04-01"`

  - `"dreaming-2026-04-21"`

  - `"thinking-token-count-2026-05-13"`

  - `"server-side-fallback-2026-06-01"`

  - `"server-side-fallback-2026-07-01"`

  - `"fallback-credit-2026-06-01"`

  - `"fallback-credit-2026-07-01"`

  - `"agent-memory-2026-07-22"`

  - `"mid-conversation-tool-changes-2026-07-01"`

  - `"compact-2026-01-12"`

  - `"computer-use-2025-11-24"`

  - `"mcp-tunnels-2026-06-22"`

  - `"structured-outputs-2025-11-13"`

  - `"task-budgets-2026-03-13"`

  - `"thinking-display-updates-2026-08-18"`

  - `"mid-conversation-output-config-2026-07-01"`

  - `"thinking-binding-controls-2026-08-01"`

  - `"mid-conversation-system-clear-at-2026-08-21"`

  - `"compact-2026-09-04"`

  - `"inline-tools-2026-09-15"`

  - `"mcp-client-2026-09-15"`

  - `"ce-plugins-2026-09-01"`

  - `"spend-limit-reads-2026-09-26"`

  - `"telemetry-destinations-2026-08-11"`

  - `"webhooks-2026-10-07"`

  - `"admin-user-sign-out-2026-10-08"`

  - `"message-threads-2026-08-12"`

  - `"analytics-usage-cost-2026-08-24"`

  - `"experimental-claude-tag-2026-10-21"`

  - `"admin-ip-allowlist-2026-10-22"`

  - `"ce-claude-code-managed-settings-2026-10-06"`

  - `"ce-connectors-2026-09-16"`

  - `"ce-project-tags-2026-10-09"`

  - `"efs-2026-10-01"`

  - `"google-managed-data-controls-2026-09-01"`

  - `"mcp-client-2026-11-21"`

  - `"platform-efs-attestation-2026-11-05"`

  - `"resumption-2026-10-08"`

  - `"thinking-display-titles-2026-12-01"`

  - `"user-profiles-billing-2026-10-01"`

#### Body parameters

- `cmek: optional BetaGoogleManagedProjectCMEKControlParams`

  The customer-managed encryption key control. Leave it out to keep the control as it is. Send `cmek`, `storage`, or both.

  - `BetaGoogleManagedProjectCMEKDisabledParams object`

    Turns the control off and removes every region's key.

    - `type: "disabled"`

  - `BetaGoogleManagedProjectCMEKEnabledParams object`

    Turns the control on, or changes its keys while it is on.

    - `type: "enabled"`

    - `external_key_ids: optional map[string]`

      The External Key to use in each region, keyed by region code, such as `us` or `eu`. An External Key ID (`ekey_...`) sets that region's key, `null` removes it, and a region you leave out keeps its key. While the control is on, at least one region must have a key.

- `storage: optional BetaGoogleManagedProjectStorageControlParams`

  The customer-owned storage control. Leave it out to keep the control as it is. Send `cmek`, `storage`, or both.

  - `BetaGoogleManagedProjectStorageDisabledParams object`

    Turns the control off and removes every region's bucket.

    - `type: "disabled"`

  - `BetaGoogleManagedProjectStorageEnabledParams object`

    Turns the control on, or changes its buckets while it is on.

    - `type: "enabled"`

    - `buckets: optional map[BetaGoogleManagedProjectBucketReference]`

      The bucket to use in each region, keyed by region code, such as `us` or `eu`. An object with `project_number` and `bucket_name` sets that region's bucket, `null` removes it, and a region you leave out keeps its bucket. A bucket can serve only one region. While the control is on, at least one region must have a bucket.

      - `bucket_name: string`

        The bucket's Cloud Storage name.

      - `project_number: string`

        The number of the Google Cloud project that holds the bucket, in decimal.
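
A minimal sketch of an update request built from these parameters: it sets a key and a bucket for `us`, removes the key for `eu`, and leaves every other region as it is. `update_data_controls` is a hypothetical wrapper, the bucket name is a placeholder, the key ID is reused from the sample response, and the `content-type` header matches the POST example below. The other headers match the GET example.

```bash
# Set the us key, remove the eu key, and set the us bucket.
# The bucket name is a hypothetical placeholder.
body='{
  "cmek": {
    "type": "enabled",
    "external_key_ids": {"us": "ekey_01SDCCSbTxrXDpWc1phhtcfK", "eu": null}
  },
  "storage": {
    "type": "enabled",
    "buckets": {
      "us": {"project_number": "123456789012", "bucket_name": "example-us-bucket"}
    }
  }
}'

# Hypothetical wrapper. $1: project number. $2: JSON request body.
# The JSON body is sent with content-type application/json.
update_data_controls() {
  curl -X POST "https://api.anthropic.com/v1/organizations/providers/google/projects/$1/data_controls" \
      -H 'content-type: application/json' \
      -H 'anthropic-version: 2026-10-21' \
      -H 'anthropic-beta: google-managed-data-controls-2026-09-01' \
      -H "Authorization: Bearer $ANTHROPIC_API_KEY" \
      -d "$2"
}
```

Call it as `update_data_controls "$PROJECT_NUMBER" "$body"`. Sending `{"cmek": {"type": "disabled"}}` instead would turn the key control off and leave the storage control unchanged.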

#### Returns

- `BetaGoogleManagedProjectDataControls object`

  A Google Cloud project's encryption key and storage bucket settings for Claude on Google Cloud's Agent Platform. Your organization has one of these objects for each Google Cloud project that it has proved it owns. You can read and update the object, but not create or delete it.

  Keys and buckets are set per region. A request's region depends on the Google endpoint it is sent to. `us` covers the US multi-region endpoint and the regional endpoint of every location whose name starts with `us-`. `eu` covers the EU multi-region endpoint and the regional endpoint of every location whose name starts with `europe-`. `sg` covers the `asia-southeast1` regional endpoint. `global` covers the global endpoint, wherever Google serves the request. Anthropic may add regions.

  - `type: "google_managed_project_data_controls"`

    Object type. Always `google_managed_project_data_controls`.

    default: google_managed_project_data_controls

  - `cmek: BetaGoogleManagedProjectCMEKControl`

    The customer-managed encryption key control: the key in your Google Cloud KMS that is set for each region. It covers the project's requests that name no user profile, and those that name a user profile with no key of its own for the project.

    - `BetaGoogleManagedProjectCMEKDisabled object`

      The control is off and has no keys.

      - `type: "disabled"`

        default: disabled

      - `retired_keys: array of BetaGoogleManagedProjectRetiredKey`

        Keys that a region has retired, earliest `expires_at` first.

        - `expires_at: string`

          When this entry is removed, in RFC 3339 format.

          format: date-time

        - `external_key_id: string`

          The ID of the retired External Key (`ekey_...`).

        - `region: string`

          The code of the region that retired the key.

    - `BetaGoogleManagedProjectCMEKEnabled object`

      The control is on and has a key for at least one region.

      - `type: "enabled"`

        default: enabled

      - `external_key_ids: map[string]`

        The ID of the External Key configured for each region (`ekey_...`), keyed by region code. A region with no key is left out.

      - `retired_keys: array of BetaGoogleManagedProjectRetiredKey`

        Keys that a region has retired, earliest `expires_at` first.

        - `expires_at: string`

          When this entry is removed, in RFC 3339 format.

          format: date-time

        - `external_key_id: string`

          The ID of the retired External Key (`ekey_...`).

        - `region: string`

          The code of the region that retired the key.

      - `status: map[BetaGoogleManagedProjectCMEKRegionStatus]`

        Each region's status for the control, keyed by region code. A region that is not offered to your organization may have no entry, and Anthropic may add regions.

        - `BetaGoogleManagedProjectCMEKRegionNotConfigured object`

          No key is set for this region.

          - `type: "not_configured"`

            default: not_configured

          - `effective_external_key_id: string or null`

            The ID of the External Key that the region applies now (`ekey_...`). While a replacement key is `pending` or `failed`, this is the previous key. `null` when the region applies no key.

        - `BetaGoogleManagedProjectCMEKRegionPending object`

          The region is validating the configured key, or the key has passed validation and the region has not started to apply it.

          - `type: "pending"`

            default: pending

          - `effective_external_key_id: string or null`

            The ID of the External Key that the region applies now (`ekey_...`). While a replacement key is `pending` or `failed`, this is the previous key. `null` when the region applies no key.

          - `error: string or null`

            Why the latest validation attempt failed. `null` when no attempt has failed.

        - `BetaGoogleManagedProjectCMEKRegionActive object`

          The configured key passed validation, and the region applies it.

          - `type: "active"`

            default: active

          - `effective_external_key_id: string or null`

            The ID of the External Key that the region applies now (`ekey_...`). While a replacement key is `pending` or `failed`, this is the previous key. `null` when the region applies no key.

          - `error: string or null`

            Why Google Cloud KMS refused the region's latest use of the key. `null` when the region has no refusal to report. A `null` does not mean that the key works.

          - `last_checked_at: string or null`

            When the region last got a successful answer from Google Cloud KMS for the key, in RFC 3339 format. `null` when it has none to report.

            format: date-time

          - `validated_at: string`

            When the status last became `active`, in RFC 3339 format.

            format: date-time

        - `BetaGoogleManagedProjectCMEKRegionFailed object`

          The region stopped retrying validation before the configured key passed. To restart validation, send the region a key again. It can be the same key.

          - `type: "failed"`

            default: failed

          - `effective_external_key_id: string or null`

            The ID of the External Key that the region applies now (`ekey_...`). While a replacement key is `pending` or `failed`, this is the previous key. `null` when the region applies no key.

          - `error: string`

            Why the region cannot use the configured key.

        - `BetaGoogleManagedProjectCMEKRegionSuspended object`

          Anthropic has withdrawn or paused its approval of customer-managed keys for this project, so the region does not apply the control.

          - `type: "suspended"`

            default: suspended

          - `effective_external_key_id: string or null`

            The ID of the External Key that the region applies now (`ekey_...`). While a replacement key is `pending` or `failed`, this is the previous key. `null` when the region applies no key.

  - `project_number: string`

    The number of the Google Cloud project that these controls belong to, in decimal.

  - `storage: BetaGoogleManagedProjectStorageControl`

    The customer-owned storage control: the Cloud Storage bucket of yours that is set for each region. It covers the project's requests that name no user profile, and those that name a user profile with no bucket of its own for the project.

    - `BetaGoogleManagedProjectStorageDisabled object`

      The control is off and has no buckets.

      - `type: "disabled"`

        default: disabled

      - `retired_buckets: array of BetaGoogleManagedProjectRetiredBucket`

        Buckets that a region has retired, earliest `expires_at` first.

        - `bucket_name: string`

          The bucket's Cloud Storage name.

        - `expires_at: string`

          When this entry is removed, in RFC 3339 format.

          format: date-time

        - `project_number: string`

          The number of the Google Cloud project that holds the bucket, in decimal.

        - `region: string`

          The code of the region that retired the bucket.

    - `BetaGoogleManagedProjectStorageEnabled object`

      The control is on and has a bucket for at least one region.

      - `type: "enabled"`

        default: enabled

      - `buckets: map[BetaGoogleManagedProjectStorageBucket]`

        The bucket configured for each region, keyed by region code. A region with no bucket is left out.

        - `bucket_name: string`

          The bucket's Cloud Storage name.

        - `kms_key_name: string or null`

          The resource name of the Cloud KMS key that the bucket encrypts objects under by default. `null` until the region has confirmed the bucket, and when the bucket has no default key.

        - `location: string or null`

          The bucket's location, as Cloud Storage reports it. `null` until the region has confirmed the bucket.

        - `project_id: string or null`

          The ID of the project that holds the bucket. `null` until the region has confirmed the bucket.

        - `project_number: string`

          The number of the Google Cloud project that holds the bucket, in decimal.

      - `retired_buckets: array of BetaGoogleManagedProjectRetiredBucket`

        Buckets that a region has retired, earliest `expires_at` first.

        - `bucket_name: string`

          The bucket's Cloud Storage name.

        - `expires_at: string`

          When this entry is removed, in RFC 3339 format.

          format: date-time

        - `project_number: string`

          The number of the Google Cloud project that holds the bucket, in decimal.

        - `region: string`

          The code of the region that retired the bucket.

      - `status: map[BetaGoogleManagedProjectStorageRegionStatus]`

        Each region's status for the control, keyed by region code. A region that is not offered to your organization may have no entry, and Anthropic may add regions.

        - `BetaGoogleManagedProjectStorageRegionNotConfigured object`

          No bucket is set for this region.

          - `type: "not_configured"`

            default: not_configured

          - `effective_bucket: BetaGoogleManagedProjectEffectiveBucket or null`

            The bucket that the region applies now. While a replacement bucket is `pending` or `failed`, this is the previous bucket. `null` when the region applies no bucket.

            - `bucket_name: string`

              The bucket's Cloud Storage name.

            - `project_number: string`

              The number of the Google Cloud project that holds the bucket, in decimal.

        - `BetaGoogleManagedProjectStorageRegionPending object`

          The region is verifying the configured bucket.

          - `type: "pending"`

            default: pending

          - `effective_bucket: BetaGoogleManagedProjectEffectiveBucket or null`

            The bucket that the region applies now. While a replacement bucket is `pending` or `failed`, this is the previous bucket. `null` when the region applies no bucket.

          - `failed_checks: array of BetaGoogleManagedProjectStorageFailedCheck`

            The checks that the latest reported verification attempt failed. Empty when none has failed.

            - `check: "bucket_settings" or "deletion_policy" or "encryption" or 8 more`

              Which check failed, such as `label_mismatch` or `grant_mismatch`. Anthropic may add values.

              - `"bucket_settings"`

              - `"deletion_policy"`

              - `"encryption"`

              - `"grant_mismatch"`

              - `"kms_key_refused"`

              - `"label_mismatch"`

              - `"lifecycle_rules"`

              - `"location_mismatch"`

              - `"probe_failed"`

              - `"project_not_verified"`

              - `"versioning"`

            - `message: string`

              What failed and, where you can fix it, what to change.

            - `role: "ingest" or "maintenance" or "media_erasure" or 2 more or null`

              For a check on one of the accounts that Anthropic uses to reach the bucket, the kind of access that account has, such as `ingest`. `null` for any other check. Anthropic may add values.

              - `"ingest"`

              - `"maintenance"`

              - `"media_erasure"`

              - `"read"`

              - `"verify"`

        - `BetaGoogleManagedProjectStorageRegionActive object`

          The configured bucket passed verification, and the region applies it.

          - `type: "active"`

            default: active

          - `effective_bucket: BetaGoogleManagedProjectEffectiveBucket or null`

            The bucket that the region applies now. While a replacement bucket is `pending` or `failed`, this is the previous bucket. `null` when the region applies no bucket.

          - `failed_checks: array of BetaGoogleManagedProjectStorageFailedCheck`

            The checks that the latest reported daily verification failed. Empty when it passed.

            - `check: "bucket_settings" or "deletion_policy" or "encryption" or 8 more`

              Which check failed, such as `label_mismatch` or `grant_mismatch`. Anthropic may add values.

            - `message: string`

              What failed and, where you can fix it, what to change.

            - `role: "ingest" or "maintenance" or "media_erasure" or 2 more or null`

              For a check on one of the accounts that Anthropic uses to reach the bucket, the kind of access that account has, such as `ingest`. `null` for any other check. Anthropic may add values.

          - `validated_at: string`

            When the status last became `active`, in RFC 3339 format.

            format: date-time

        - `BetaGoogleManagedProjectStorageRegionFailed object`

          The region stopped retrying verification before the configured bucket passed. To restart verification, send a bucket for the region again; it can be the same bucket.

          - `type: "failed"`

            default: failed

          - `effective_bucket: BetaGoogleManagedProjectEffectiveBucket or null`

            The bucket that the region applies now. While a replacement bucket is `pending` or `failed`, this is the previous bucket. `null` when the region applies no bucket.

          - `failed_checks: array of BetaGoogleManagedProjectStorageFailedCheck`

            The checks that the last reported verification attempt failed.

            - `check: "bucket_settings" or "deletion_policy" or "encryption" or 8 more`

              Which check failed, such as `label_mismatch` or `grant_mismatch`. Anthropic may add values.

            - `message: string`

              What failed and, where you can fix it, what to change.

            - `role: "ingest" or "maintenance" or "media_erasure" or 2 more or null`

              For a check on one of the accounts that Anthropic uses to reach the bucket, the kind of access that account has, such as `ingest`. `null` for any other check. Anthropic may add values.

        - `BetaGoogleManagedProjectStorageRegionSuspended object`

          Anthropic has withdrawn or paused its approval of customer-owned storage for this project, so the region does not apply the control.

          - `type: "suspended"`

            default: suspended

          - `effective_bucket: BetaGoogleManagedProjectEffectiveBucket or null`

            The bucket that the region applies now. While a replacement bucket is `pending` or `failed`, this is the previous bucket. `null` when the region applies no bucket.

  - `updated_at: string`

    When an update last changed a control, or a region's status last changed, in RFC 3339 format. These events do not change this value: a region entering or leaving `suspended`, a change to `last_checked_at` alone, and the removal of a retired entry.

    format: date-time
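
The `storage` fields above can be combined into a per-region report. This is a minimal sketch, assuming the response has already been decoded into a dictionary. The `region_report` helper, its output keys, and the sample bucket names are hypothetical.

```python
def region_report(storage: dict) -> dict:
    """Hypothetical helper: summarize each region of a `storage` control."""
    if storage["type"] != "enabled":
        return {}  # A disabled control has no `buckets` or `status` map.

    report = {}
    for region, status in storage["status"].items():
        # A region with no bucket is left out of `buckets`.
        configured = storage["buckets"].get(region)
        effective = status.get("effective_bucket")
        configured_name = configured["bucket_name"] if configured else None
        effective_name = effective["bucket_name"] if effective else None
        report[region] = {
            "status": status["type"],
            "configured": configured_name,
            "effective": effective_name,
            # True while the previous bucket still applies during a replacement.
            "using_previous_bucket": status["type"] in ("pending", "failed")
            and effective_name is not None
            and effective_name != configured_name,
            # Only pending, active and failed regions list `failed_checks`.
            "failed_checks": [c["check"] for c in status.get("failed_checks", [])],
            # A failed region no longer retries until it is sent a bucket again.
            "resend_bucket": status["type"] == "failed",
        }
    return report


# Hypothetical sample data, trimmed to the fields read above.
sample_storage = {
    "type": "enabled",
    "buckets": {
        "us": {"bucket_name": "new-us-bucket"},
        "eu": {"bucket_name": "eu-bucket"},
    },
    "status": {
        "us": {
            "type": "failed",
            "effective_bucket": {"bucket_name": "old-us-bucket"},
            "failed_checks": [{"check": "grant_mismatch"}],
        },
        "eu": {
            "type": "active",
            "effective_bucket": {"bucket_name": "eu-bucket"},
            "failed_checks": [],
        },
    },
}

for region, summary in region_report(sample_storage).items():
    print(region, summary)
```

The sketch passes region codes and `check` values through as plain strings instead of validating them against a fixed list, because Anthropic may add both.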

#### Errors

Any method can also return the general [HTTP errors](https://platform.claude.com/docs/en/api/errors?sdk=http).

Each code below is the value of `error.details.error_code` in the response body.

- `cmek_not_approved` (HTTP status 400)

  Anthropic has not approved customer-managed encryption keys for the organization, project or user profile this request applies to, or has paused or withdrawn its approval. If you did not expect this, contact Anthropic.

- `external_key_not_found` (HTTP status 400)

  The organization has no active External Key with this ID. The message names the field.

- `external_key_provider_mismatch` (HTTP status 400)

  The External Key is held by a key management service that this endpoint does not accept. The message names the field and the service that the endpoint accepts.

- `gcp_project_not_verified` (HTTP status 400)

  The organization has not proved that it owns the Google Cloud project that holds the key or bucket. The message names the field.

- `key_profile_mismatch` (HTTP status 400)

  After this request, the External Key and the Workspace would not have the same user profile. A key and its Workspace must have the same user profile, or both have none.

- `organization_not_eligible` (HTTP status 400)

  The feature is not offered to this organization. The error's `message` either names the kind of organization or, when it names none, says to contact your Anthropic account team.

- `region_not_supported` (HTTP status 400)

  The request names a region code that the control does not accept from this organization. The message names the field.

- `storage_not_approved` (HTTP status 400)

  Anthropic has not approved keeping data in a customer-owned storage bucket for the organization, project or user profile this request applies to, or has paused or withdrawn its approval. If you did not expect this, contact Anthropic.

- `sandbox_egress_restricted` (HTTP status 403)

  The request came from a Claude sandbox with restricted network access, which is not allowed to make this request. Send it from outside the sandbox, or from a sandbox with unrestricted network access.

- `gcp_project_controlled_by_another_organization` (HTTP status 409)

  Another organization has data controls turned on for this Google Cloud project, or turned them off recently. The message says how long to wait.

- `storage_in_use` (HTTP status 409)

  The bucket is already in use, or was in use recently. Name a different bucket.

- `authorization_check_unavailable` (HTTP status 503)

  One of the organization's approvals from Anthropic could not be read at the time of the request, so nothing was done. Retry the request, waiting for the `Retry-After` delay first if the response gives one.
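
One way to act on these codes is to map each to a next step. This is a sketch, not an official client: the `next_step` helper, the action names, the grouping of codes, and the 5-second fallback delay are assumptions made for illustration.

```python
# Assumed grouping, derived from the error descriptions above.
ACTIONS = {
    "cmek_not_approved": "contact_anthropic",
    "storage_not_approved": "contact_anthropic",
    "organization_not_eligible": "contact_anthropic",
    "external_key_not_found": "fix_request",
    "external_key_provider_mismatch": "fix_request",
    "gcp_project_not_verified": "fix_request",
    "key_profile_mismatch": "fix_request",
    "region_not_supported": "fix_request",
    "storage_in_use": "fix_request",
    "sandbox_egress_restricted": "change_network",
    "gcp_project_controlled_by_another_organization": "wait",
    "authorization_check_unavailable": "retry",
}


def next_step(body: dict, headers: dict, fallback_delay: float = 5.0):
    """Hypothetical helper: return (action, retry delay in seconds or None)."""
    error = body.get("error") or {}
    code = (error.get("details") or {}).get("error_code")
    # General HTTP errors and unknown codes fall through to "unhandled".
    action = ACTIONS.get(code, "unhandled")
    if action != "retry":
        return action, None

    # HTTP header names are case-insensitive, so compare in lowercase.
    lowered = {name.lower(): value for name, value in headers.items()}
    try:
        return action, float(lowered.get("retry-after"))
    except (TypeError, ValueError):
        # Header missing, or not a number of seconds (for example, an HTTP date).
        return action, fallback_delay


# Hypothetical error body, trimmed to the documented path.
body = {"error": {"details": {"error_code": "authorization_check_unavailable"}}}
print(next_step(body, {"Retry-After": "10"}))  # ('retry', 10.0)
```

Only `authorization_check_unavailable` is retried here, since it is the only code whose description says to retry the same request.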

#### Example

```bash
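# Set PROJECT_NUMBER (the project's number, not its ID) and ANTHROPIC_API_KEY first.
# Passing -d makes curl send a POST request; the JSON body here is empty.
curl "https://api.anthropic.com/v1/organizations/providers/google/projects/$PROJECT_NUMBER/data_controls" \
    -H 'Content-Type: application/json' \
    -H 'anthropic-version: 2026-10-21' \
    -H 'anthropic-beta: google-managed-data-controls-2026-09-01' \
    -H "Authorization: Bearer $ANTHROPIC_API_KEY" \
    -d '{}'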
```
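
The same request can be sketched with the Python standard library. The URL and headers are copied from the `curl` command, and the method is `POST` because that is what `curl` sends with `-d`. The `build_request` and `send` helpers and the placeholder key are hypothetical.

```python
import json
import urllib.request

BASE_URL = "https://api.anthropic.com/v1/organizations/providers/google/projects"


def build_request(project_number: str, api_key: str, body: dict) -> urllib.request.Request:
    """Hypothetical helper: build the request without sending it."""
    return urllib.request.Request(
        f"{BASE_URL}/{project_number}/data_controls",
        data=json.dumps(body).encode("utf-8"),
        headers={
            "Content-Type": "application/json",
            "anthropic-version": "2026-10-21",
            "anthropic-beta": "google-managed-data-controls-2026-09-01",
            "Authorization": f"Bearer {api_key}",
        },
        method="POST",
    )


def send(request: urllib.request.Request) -> dict:
    """Hypothetical helper: send the request and decode the JSON response."""
    # urlopen raises urllib.error.HTTPError for 4xx and 5xx responses.
    with urllib.request.urlopen(request, timeout=30) as response:
        return json.load(response)


# Build only; nothing is sent until send(request) is called.
request = build_request("123456789012", "placeholder-key", {})
print(request.get_method(), request.full_url)
```

Keeping construction separate from sending makes it possible to inspect the URL, headers and body before any call reaches the API.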

##### Response (200)

```json
{
  "cmek": {
    "retired_keys": [
      {
        "expires_at": "2019-12-27T18:11:19.117Z",
        "external_key_id": "ekey_01SDCCSbTxrXDpWc1phhtcfK",
        "region": "us"
      }
    ],
    "type": "disabled"
  },
  "project_number": "123456789012",
  "storage": {
    "retired_buckets": [
      {
        "bucket_name": "bucket_name",
        "expires_at": "2019-12-27T18:11:19.117Z",
        "project_number": "project_number",
        "region": "us"
      }
    ],
    "type": "disabled"
  },
  "type": "google_managed_project_data_controls",
  "updated_at": "2019-12-27T18:11:19.117Z"
}
```
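
A client might merge the retired keys and retired buckets from a response like this into one list ordered by removal time. This is a minimal sketch using values from the sample response; the `parse_rfc3339` and `retired_entries` helpers are hypothetical.

```python
from datetime import datetime


def parse_rfc3339(value: str) -> datetime:
    """Hypothetical helper: parse timestamps shaped like the sample above."""
    # Before Python 3.11, fromisoformat does not accept a trailing "Z".
    return datetime.fromisoformat(value.replace("Z", "+00:00"))


def retired_entries(controls: dict) -> list:
    """Hypothetical helper: (expires_at, kind, region, name), earliest first."""
    entries = [
        (parse_rfc3339(k["expires_at"]), "key", k["region"], k["external_key_id"])
        for k in controls["cmek"].get("retired_keys", [])
    ]
    entries += [
        (parse_rfc3339(b["expires_at"]), "bucket", b["region"], b["bucket_name"])
        for b in controls["storage"].get("retired_buckets", [])
    ]
    # Tuples compare item by item, so this sorts by expiry time first.
    return sorted(entries)


# The sample response, trimmed to the fields read above.
controls = {
    "cmek": {
        "retired_keys": [
            {
                "expires_at": "2019-12-27T18:11:19.117Z",
                "external_key_id": "ekey_01SDCCSbTxrXDpWc1phhtcfK",
                "region": "us",
            }
        ]
    },
    "storage": {
        "retired_buckets": [
            {
                "bucket_name": "bucket_name",
                "expires_at": "2019-12-27T18:11:19.117Z",
                "region": "us",
            }
        ]
    },
}

for expires_at, kind, region, name in retired_entries(controls):
    print(expires_at.isoformat(), kind, region, name)
```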