---
title: Increase Requests
url: https://platform.claude.com/docs/en/api/beta/organization/spend_limits/increase_requests
---

# Increase Requests

## List Spend Limit Increase Requests

**GET** `/v1/organizations/spend_limit_increase_requests`

List spend limit increase requests, most recent first.

Pending requests include a live `spend_summary` for the requester.
Requests whose requester is no longer a member are excluded.

### Query parameters

- `"actor_ids[]": optional array of string`

  Filter by requester, as `user_...` tagged IDs.

- `limit: optional number`

  Maximum number of requests to return per page.

  default: 20, minimum: 1, maximum: 1000

- `page: optional string`

  Opaque cursor from a previous response's `next_page`.

- `"status[]": optional array of BetaSpendLimitIncreaseRequestStatus`

  Filter by status. Omit to return all.

  - `"approved"`

  - `"denied"`

  - `"pending"`
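
The array filters above can be combined in one call. This is a minimal sketch, assuming the server accepts array parameters as repeated keys (`actor_ids[]=a&actor_ids[]=b`). The function name `list_increase_requests` and the page size of 100 are hypothetical choices.

```bash
# Hypothetical helper: list requests with one status, optionally for specific requesters.
# Usage: list_increase_requests STATUS [USER_ID...]
list_increase_requests() {
  local wanted_status="$1" id
  shift

  # Replace each user ID in "$@" with a repeated actor_ids[] parameter.
  # Assumption: array filters are sent as repeated keys.
  for id in "$@"; do
    set -- "$@" --data-urlencode "actor_ids%5B%5D=$id"
    shift
  done

  # -G moves the data into the query string. curl encodes only the value,
  # so the brackets in the parameter names are pre-encoded as %5B%5D.
  curl -sS -G https://api.anthropic.com/v1/organizations/spend_limit_increase_requests \
      --data-urlencode "status%5B%5D=$wanted_status" \
      --data-urlencode 'limit=100' \
      "$@" \
      -H 'anthropic-version: 2026-10-21' \
      -H "Authorization: Bearer $ANTHROPIC_API_KEY"
}
```

For example, `list_increase_requests pending user_01WxYzAbCdEfGhJkMnPqRsTu` asks for that member's pending requests, and `list_increase_requests pending` asks for everyone's.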

### Headers

- `"anthropic-version": optional string`

  The version of the Claude API you want to use.

  Read more in our [versioning guide and version history](https://platform.claude.com/docs/en/api/versioning?sdk=http).

### Returns

- `data: array of BetaSpendLimitIncreaseRequest`

  - `type: "spend_limit_increase_request"`

    default: spend_limit_increase_request

  - `id: string`

  - `actor: BetaSpendLimitIncreaseRequestActor`

    Who submitted the increase request.

    - `BetaSpendLimitUserActor object`

      A user within the organization. `name` and `email_address` are
      null when the underlying account is unavailable or has been deleted;
      `deleted` is true only for deleted accounts.

      - `type: "user_actor"`

        Actor type. Always `user_actor`.

        default: user_actor

      - `deleted: boolean`

        True only when the underlying account has been deleted.

        default: false

      - `email_address: string or null`

        The user's email address. Null when the account is unavailable or has been deleted.

      - `name: string or null`

        The user's current display name. Null when the account is unavailable, has been deleted, or has no name set.

      - `user_id: string`

        Tagged ID of the user.

    - `BetaSpendLimitScopedAPIKeyActor object`

      A scoped Admin API key acting on behalf of the organization.

      - `type: "scoped_api_key_actor"`

        default: scoped_api_key_actor

      - `scoped_api_key_id: string`

  - `created_at: string`

    format: date-time

  - `period: BetaSpendLimitPeriod`

    - `"daily"`

    - `"monthly"`

    - `"weekly"`

  - `resolution: BetaSpendLimitIncreaseRequestResolution or null`

    How the request was resolved, or `null` while it is pending.

    - `BetaSpendLimitIncreaseRequestDecisionResolution object`

      The request was resolved in some way other than automatic approval: an
      approve or deny call to this API, an admin's action in claude.ai, or an
      action by Anthropic.

      - `type: "decision"`

        Always `decision` for this variant.

        default: decision

    - `BetaSpendLimitIncreaseRequestAutoApprovalResolution object`

      The request was approved automatically under the organization's
      auto-approval setting. The member's per-user limit for the request's
      `period` was raised by a fixed amount for the rest of that period. While
      the raise is in place, that limit's `auto_raise` field reports when the
      raise expires.

      - `type: "auto_approval"`

        Always `auto_approval` for this variant.

        default: auto_approval

      - `amount: string`

        The per-user limit the approval set, as a non-negative integer decimal string in the minor unit of `currency`.

      - `currency: string`

        ISO 4217 code of the currency of `amount` and `increase_amount`.

      - `increase_amount: string`

        The amount the approval added to the limit that blocked the member, as a non-negative integer decimal string in the minor unit of `currency`.

  - `resolved_at: string or null`

    format: date-time

  - `resolved_by: BetaSpendLimitIncreaseRequestResolvedBy or null`

    Who approved or denied the increase request.

    - `BetaSpendLimitUserActor object`

      A user within the organization. `name` and `email_address` are
      null when the underlying account is unavailable or has been deleted;
      `deleted` is true only for deleted accounts.

    - `BetaSpendLimitScopedAPIKeyActor object`

      A scoped Admin API key acting on behalf of the organization.

  - `spend_summary: BetaSpendSummary or null`

    Per-member effective-limit report row (`GET /spend_limits/effective`).

    - `actor: BetaSpendLimitUserActor or BetaSpendLimitScopedAPIKeyActor`

      - `BetaSpendLimitUserActor object`

        A user within the organization. `name` and `email_address` are
        null when the underlying account is unavailable or has been deleted;
        `deleted` is true only for deleted accounts.

      - `BetaSpendLimitScopedAPIKeyActor object`

        A scoped Admin API key acting on behalf of the organization.

    - `amount: string or null`

      Effective limit amount as a non-negative integer decimal string in the minor unit of `currency` (cents for USD). `null` means no limit applies for this row's `period`. Each period resolves independently, so another period may still cap this member.

    - `auto_raise: BetaSpendLimitAutoRaise or null`

      The `auto_raise` of the limit that `spend_limit_id` identifies: `null` unless `source` is the member's own per-user limit (type `user`) and that limit has an automatic raise.

      - `expires_at: string`

        RFC 3339 datetime at which the raise expires: the start of the limit's next period. The limit keeps the raised amount until Anthropic reverts it some time later, so this timestamp can be in the past.

        format: date-time

      - `reverts_to: BetaSpendLimitAutoRaiseRevertsTo`

        What the revert does: restore the member's earlier per-user amount, or remove this limit so an inherited one applies again.

        - `BetaSpendLimitAutoRaiseRevertsToAmount object`

          The member had a per-user limit before the raise. The revert restores
          this amount.

          - `type: "amount"`

            Always `amount` for this variant.

            default: amount

          - `amount: string`

            The per-user limit the member had before the raise, as a non-negative integer decimal string in the minor unit of the limit's `currency`.

        - `BetaSpendLimitAutoRaiseRevertsToInherited object`

          The member had no per-user limit for this period before the raise. The
          revert removes this limit, and any inherited limit applies again.

          - `type: "inherited"`

            Always `inherited` for this variant.

            default: inherited

      - `spend_limit_increase_request_id: string`

        Tagged ID (`slir_...`) of the spend limit increase request whose automatic approval set this limit.

    - `currency: string`

      ISO 4217 code of the organization's billing currency; the unit for `amount` and `period_to_date_spend`.

    - `period: BetaSpendLimitPeriod`

      Period this row's effective limit and spend are reported for.

    - `period_to_date_spend: string`

      The member's spend so far in the current period, as a non-negative decimal string in the minor unit of `currency` (cents for USD). Metered usage is not rounded to whole cents, so the value may carry fractional minor units up to three decimal places (e.g. `"12050.5"`). Reads as `"0"` when the spend reading is temporarily unavailable.

    - `scope: BetaSpendLimitUserScope or BetaSpendLimitSeatTierScope or BetaSpendLimitRBACGroupScope or 4 more`

      - `BetaSpendLimitUserScope object`

        Scope selecting a single member of the organization.

        - `type: "user"`

          Scope type. Always `user` for this scope.

          default: user

        - `user_id: string`

          Tagged ID of the member the spend limit applies to.

      - `BetaSpendLimitSeatTierScope object`

        - `type: "seat_tier"`

          default: seat_tier

        - `seat_tier: string`

      - `BetaSpendLimitRBACGroupScope object`

        - `type: "rbac_group"`

          default: rbac_group

        - `rbac_group_id: string`

      - `BetaSpendLimitOrganizationServiceScope object`

        - `type: "organization_service"`

          default: organization_service

        - `service: string`

      - `BetaSpendLimitOrganizationScope object`

        - `type: "organization"`

          default: organization

      - `BetaSpendLimitWorkspaceScope object`

        Scope selecting one workspace of a Claude Console organization.

        - `type: "workspace"`

          Scope type. Always `workspace` for this scope.

          default: workspace

        - `workspace_id: string`

          Tagged ID of the workspace the spend limit applies to.

      - `BetaSpendLimitUsageTierScope object`

        Scope of the monthly spend cap Anthropic sets for a Claude Console
        organization from its usage tier, or a higher cap Anthropic granted the
        organization. Read-only; its `created_at` and `updated_at` are the
        organization's creation time, so `amount` can change while `updated_at` stays
        the same.

        - `type: "usage_tier"`

          Scope type. Always `usage_tier` for this scope.

          default: usage_tier

    - `source: BetaSpendLimitUserScope or BetaSpendLimitSeatTierScope or BetaSpendLimitRBACGroupScope or 4 more`

      - `BetaSpendLimitUserScope object`

        Scope selecting a single member of the organization.

      - `BetaSpendLimitSeatTierScope object`

      - `BetaSpendLimitRBACGroupScope object`

      - `BetaSpendLimitOrganizationServiceScope object`

      - `BetaSpendLimitOrganizationScope object`

      - `BetaSpendLimitWorkspaceScope object`

        Scope selecting one workspace of a Claude Console organization.

      - `BetaSpendLimitUsageTierScope object`

        Scope of the monthly spend cap Anthropic sets for a Claude Console
        organization from its usage tier, or a higher cap Anthropic granted the
        organization. Read-only; its `created_at` and `updated_at` are the
        organization's creation time, so `amount` can change while `updated_at` stays
        the same.

    - `spend_limit_id: string`

  - `status: BetaSpendLimitIncreaseRequestStatus`

    - `"approved"`

    - `"denied"`

    - `"pending"`

- `next_page: string or null`

  Opaque cursor to pass as `page` to fetch the next page.
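
In `spend_summary`, `amount` is an integer string or `null`, while `period_to_date_spend` may be fractional, so shell integer arithmetic cannot subtract one from the other. A minimal sketch of the remaining-spend calculation follows. The function name `remaining_spend`, passing a JSON `null` as the literal word `null`, and clamping overspend to zero are assumptions made for illustration.

```bash
# Hypothetical helper: remaining spend, in minor units, for one spend_summary row.
# Usage: remaining_spend AMOUNT PERIOD_TO_DATE_SPEND
remaining_spend() {
  # Assumption: a JSON null amount is passed as the word "null".
  if [ "$1" = "null" ]; then
    echo "no limit for this period"
    return 0
  fi

  # awk handles the fractional minor units; LC_ALL=C keeps "." as the decimal point.
  LC_ALL=C awk -v limit="$1" -v spent="$2" 'BEGIN {
    left = limit - spent
    if (left < 0) left = 0   # assumption: report overspend as zero remaining
    printf "%.3f\n", left
  }'
}

remaining_spend 50000 12050.5   # prints 37949.500
```

Because `period_to_date_spend` reads as `"0"` when the spend reading is unavailable, a result equal to the full limit does not prove the member has spent nothing.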

### Example

```bash
curl https://api.anthropic.com/v1/organizations/spend_limit_increase_requests \
    -H 'anthropic-version: 2026-10-21' \
    -H "Authorization: Bearer $ANTHROPIC_API_KEY"
```

#### Response (200)

```json
{
  "data": [
    {
      "id": "id",
      "actor": {
        "deleted": true,
        "email_address": "email_address",
        "name": "name",
        "type": "user_actor",
        "user_id": "user_01WxYzAbCdEfGhJkMnPqRsTu"
      },
      "created_at": "2019-12-27T18:11:19.117Z",
      "period": "daily",
      "resolution": {
        "type": "decision"
      },
      "resolved_at": "2019-12-27T18:11:19.117Z",
      "resolved_by": {
        "deleted": true,
        "email_address": "email_address",
        "name": "name",
        "type": "user_actor",
        "user_id": "user_01WxYzAbCdEfGhJkMnPqRsTu"
      },
      "spend_summary": {
        "actor": {
          "deleted": true,
          "email_address": "email_address",
          "name": "name",
          "type": "user_actor",
          "user_id": "user_01WxYzAbCdEfGhJkMnPqRsTu"
        },
        "amount": "50000",
        "auto_raise": {
          "expires_at": "2019-12-27T18:11:19.117Z",
          "reverts_to": {
            "amount": "50000",
            "type": "amount"
          },
          "spend_limit_increase_request_id": "spend_limit_increase_request_id"
        },
        "currency": "USD",
        "period": "daily",
        "period_to_date_spend": "12050.5",
        "scope": {
          "type": "user",
          "user_id": "user_01WxYzAbCdEfGhJkMnPqRsTu"
        },
        "source": {
          "type": "user",
          "user_id": "user_01WxYzAbCdEfGhJkMnPqRsTu"
        },
        "spend_limit_id": "spend_limit_id"
      },
      "status": "approved",
      "type": "spend_limit_increase_request"
    }
  ],
  "next_page": "next_page"
}
```
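
To read every page, feed each response's `next_page` back as the `page` parameter. This is a sketch, assuming a `null` cursor marks the last page and that cursors contain no escaped characters. The function name `list_all_increase_requests` is hypothetical, and `sed` stands in for a real JSON parser to keep the example dependency-free.

```bash
# Hypothetical helper: print every page of results, one response body after another.
list_all_increase_requests() {
  local page="" body
  while :; do
    # Send the page parameter only once a cursor is known.
    if [ -n "$page" ]; then
      set -- --data-urlencode "page=$page"
    else
      set --
    fi

    # --fail makes curl exit non-zero on HTTP errors, which stops the loop.
    body=$(curl -sS --fail -G https://api.anthropic.com/v1/organizations/spend_limit_increase_requests \
        --data-urlencode 'limit=1000' \
        "$@" \
        -H 'anthropic-version: 2026-10-21' \
        -H "Authorization: Bearer $ANTHROPIC_API_KEY") || return 1
    printf '%s\n' "$body"

    # Extract a quoted next_page value; null does not match and yields "".
    # Assumption: null means there are no more pages.
    page=$(printf '%s\n' "$body" | sed -n 's/.*"next_page": *"\([^"]*\)".*/\1/p')
    [ -n "$page" ] || break
  done
}
```

The cursor is opaque, so the loop passes it back unchanged and never tries to interpret it.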

## Get Spend Limit Increase Request

**GET** `/v1/organizations/spend_limit_increase_requests/{spend_limit_increase_request_id}`

Retrieve a spend limit increase request.

While the request is `pending`, the response includes a live `spend_summary`
for the requester, reported for the request's period.

### Path parameters

- `spend_limit_increase_request_id: string`

  Tagged ID (`slir_...`) of the spend limit increase request.

### Headers

- `"anthropic-version": optional string`

  The version of the Claude API you want to use.

  Read more in our [versioning guide and version history](https://platform.claude.com/docs/en/api/versioning?sdk=http).

### Returns

- `BetaSpendLimitIncreaseRequest object`

  - `type: "spend_limit_increase_request"`

    default: spend_limit_increase_request

  - `id: string`

  - `actor: BetaSpendLimitIncreaseRequestActor`

    Who submitted the increase request.

    - `BetaSpendLimitUserActor object`

      A user within the organization. `name` and `email_address` are
      null when the underlying account is unavailable or has been deleted;
      `deleted` is true only for deleted accounts.

      - `type: "user_actor"`

        Actor type. Always `user_actor`.

        default: user_actor

      - `deleted: boolean`

        True only when the underlying account has been deleted.

        default: false

      - `email_address: string or null`

        The user's email address. Null when the account is unavailable or has been deleted.

      - `name: string or null`

        The user's current display name. Null when the account is unavailable, has been deleted, or has no name set.

      - `user_id: string`

        Tagged ID of the user.

    - `BetaSpendLimitScopedAPIKeyActor object`

      A scoped Admin API key acting on behalf of the organization.

      - `type: "scoped_api_key_actor"`

        default: scoped_api_key_actor

      - `scoped_api_key_id: string`

  - `created_at: string`

    format: date-time

  - `period: BetaSpendLimitPeriod`

    - `"daily"`

    - `"monthly"`

    - `"weekly"`

  - `resolution: BetaSpendLimitIncreaseRequestResolution or null`

    How the request was resolved, or `null` while it is pending.

    - `BetaSpendLimitIncreaseRequestDecisionResolution object`

      The request was resolved in some way other than automatic approval: an
      approve or deny call to this API, an admin's action in claude.ai, or an
      action by Anthropic.

      - `type: "decision"`

        Always `decision` for this variant.

        default: decision

    - `BetaSpendLimitIncreaseRequestAutoApprovalResolution object`

      The request was approved automatically under the organization's
      auto-approval setting. The member's per-user limit for the request's
      `period` was raised by a fixed amount for the rest of that period. While
      the raise is in place, that limit's `auto_raise` field reports when the
      raise expires.

      - `type: "auto_approval"`

        Always `auto_approval` for this variant.

        default: auto_approval

      - `amount: string`

        The per-user limit the approval set, as a non-negative integer decimal string in the minor unit of `currency`.

      - `currency: string`

        ISO 4217 code of the currency of `amount` and `increase_amount`.

      - `increase_amount: string`

        The amount the approval added to the limit that blocked the member, as a non-negative integer decimal string in the minor unit of `currency`.

  - `resolved_at: string or null`

    format: date-time

  - `resolved_by: BetaSpendLimitIncreaseRequestResolvedBy or null`

    Who approved or denied the increase request.

    - `BetaSpendLimitUserActor object`

      A user within the organization. `name` and `email_address` are
      null when the underlying account is unavailable or has been deleted;
      `deleted` is true only for deleted accounts.

    - `BetaSpendLimitScopedAPIKeyActor object`

      A scoped Admin API key acting on behalf of the organization.

  - `spend_summary: BetaSpendSummary or null`

    Per-member effective-limit report row (`GET /spend_limits/effective`).

    - `actor: BetaSpendLimitUserActor or BetaSpendLimitScopedAPIKeyActor`

      - `BetaSpendLimitUserActor object`

        A user within the organization. `name` and `email_address` are
        null when the underlying account is unavailable or has been deleted;
        `deleted` is true only for deleted accounts.

      - `BetaSpendLimitScopedAPIKeyActor object`

        A scoped Admin API key acting on behalf of the organization.

    - `amount: string or null`

      Effective limit amount as a non-negative integer decimal string in the minor unit of `currency` (cents for USD). `null` means no limit applies for this row's `period`. Each period resolves independently, so another period may still cap this member.

    - `auto_raise: BetaSpendLimitAutoRaise or null`

      The `auto_raise` of the limit that `spend_limit_id` identifies: `null` unless `source` is the member's own per-user limit (type `user`) and that limit has an automatic raise.

      - `expires_at: string`

        RFC 3339 datetime at which the raise expires: the start of the limit's next period. The limit keeps the raised amount until Anthropic reverts it some time later, so this timestamp can be in the past.

        format: date-time

      - `reverts_to: BetaSpendLimitAutoRaiseRevertsTo`

        What the revert does: restore the member's earlier per-user amount, or remove this limit so an inherited one applies again.

        - `BetaSpendLimitAutoRaiseRevertsToAmount object`

          The member had a per-user limit before the raise. The revert restores
          this amount.

          - `type: "amount"`

            Always `amount` for this variant.

            default: amount

          - `amount: string`

            The per-user limit the member had before the raise, as a non-negative integer decimal string in the minor unit of the limit's `currency`.

        - `BetaSpendLimitAutoRaiseRevertsToInherited object`

          The member had no per-user limit for this period before the raise. The
          revert removes this limit, and any inherited limit applies again.

          - `type: "inherited"`

            Always `inherited` for this variant.

            default: inherited

      - `spend_limit_increase_request_id: string`

        Tagged ID (`slir_...`) of the spend limit increase request whose automatic approval set this limit.

    - `currency: string`

      ISO 4217 code of the organization's billing currency; the unit for `amount` and `period_to_date_spend`.

    - `period: BetaSpendLimitPeriod`

      Period this row's effective limit and spend are reported for.

    - `period_to_date_spend: string`

      The member's spend so far in the current period, as a non-negative decimal string in the minor unit of `currency` (cents for USD). Metered usage is not rounded to whole cents, so the value may carry fractional minor units up to three decimal places (e.g. `"12050.5"`). Reads as `"0"` when the spend reading is temporarily unavailable.

    - `scope: BetaSpendLimitUserScope or BetaSpendLimitSeatTierScope or BetaSpendLimitRBACGroupScope or 4 more`

      - `BetaSpendLimitUserScope object`

        Scope selecting a single member of the organization.

        - `type: "user"`

          Scope type. Always `user` for this scope.

          default: user

        - `user_id: string`

          Tagged ID of the member the spend limit applies to.

      - `BetaSpendLimitSeatTierScope object`

        - `type: "seat_tier"`

          default: seat_tier

        - `seat_tier: string`

      - `BetaSpendLimitRBACGroupScope object`

        - `type: "rbac_group"`

          default: rbac_group

        - `rbac_group_id: string`

      - `BetaSpendLimitOrganizationServiceScope object`

        - `type: "organization_service"`

          default: organization_service

        - `service: string`

      - `BetaSpendLimitOrganizationScope object`

        - `type: "organization"`

          default: organization

      - `BetaSpendLimitWorkspaceScope object`

        Scope selecting one workspace of a Claude Console organization.

        - `type: "workspace"`

          Scope type. Always `workspace` for this scope.

          default: workspace

        - `workspace_id: string`

          Tagged ID of the workspace the spend limit applies to.

      - `BetaSpendLimitUsageTierScope object`

        Scope of the monthly spend cap Anthropic sets for a Claude Console
        organization from its usage tier, or a higher cap Anthropic granted the
        organization. Read-only; its `created_at` and `updated_at` are the
        organization's creation time, so `amount` can change while `updated_at` stays
        the same.

        - `type: "usage_tier"`

          Scope type. Always `usage_tier` for this scope.

          default: usage_tier

    - `source: BetaSpendLimitUserScope or BetaSpendLimitSeatTierScope or BetaSpendLimitRBACGroupScope or 4 more`

      - `BetaSpendLimitUserScope object`

        Scope selecting a single member of the organization.

      - `BetaSpendLimitSeatTierScope object`

      - `BetaSpendLimitRBACGroupScope object`

      - `BetaSpendLimitOrganizationServiceScope object`

      - `BetaSpendLimitOrganizationScope object`

      - `BetaSpendLimitWorkspaceScope object`

        Scope selecting one workspace of a Claude Console organization.

      - `BetaSpendLimitUsageTierScope object`

        Scope of the monthly spend cap Anthropic sets for a Claude Console
        organization from its usage tier, or a higher cap Anthropic granted the
        organization. Read-only; its `created_at` and `updated_at` are the
        organization's creation time, so `amount` can change while `updated_at` stays
        the same.

    - `spend_limit_id: string`

  - `status: BetaSpendLimitIncreaseRequestStatus`

    - `"approved"`

    - `"denied"`

    - `"pending"`
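
A non-null `auto_raise` carries two facts: whether `expires_at` has passed, and what the revert will do. The sketch below reads both. It assumes UTC timestamps in the `Z` form shown in the examples, and that a raise still reported after `expires_at` has not been reverted yet. The function name `describe_auto_raise` and its output wording are hypothetical.

```bash
# Hypothetical helper: summarize a non-null auto_raise object.
# Usage: describe_auto_raise NOW EXPIRES_AT REVERT_TYPE [REVERT_AMOUNT]
describe_auto_raise() {
  local phase target

  # Assumption: both timestamps are UTC, so the first 19 characters
  # (YYYY-MM-DDTHH:MM:SS) sort chronologically as plain strings.
  if LC_ALL=C awk -v now="$1" -v expiry="$2" \
      'BEGIN { exit !(substr(now, 1, 19) < substr(expiry, 1, 19)) }'; then
    phase="active until $2"
  else
    # Assumption: a raise still present after expires_at is awaiting its revert.
    phase="expired at $2, not yet reverted"
  fi

  # Branch on reverts_to.type.
  case "$3" in
    amount) target="restores per-user limit $4" ;;
    inherited) target="removes the per-user limit" ;;
    *) echo "unknown reverts_to type: $3" >&2; return 1 ;;
  esac

  echo "$phase; revert $target"
}

# prints: expired at 2019-12-27T18:11:19.117Z, not yet reverted; revert restores per-user limit 50000
describe_auto_raise 2019-12-28T00:00:00Z 2019-12-27T18:11:19.117Z amount 50000
```

Passing the current time as an argument, for example `"$(date -u +%Y-%m-%dT%H:%M:%SZ)"`, keeps the function easy to test.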

### Example

```bash
curl "https://api.anthropic.com/v1/organizations/spend_limit_increase_requests/$SPEND_LIMIT_INCREASE_REQUEST_ID" \
    -H 'anthropic-version: 2026-10-21' \
    -H "Authorization: Bearer $ANTHROPIC_API_KEY"
```

#### Response (200)

```json
{
  "id": "id",
  "actor": {
    "deleted": true,
    "email_address": "email_address",
    "name": "name",
    "type": "user_actor",
    "user_id": "user_01WxYzAbCdEfGhJkMnPqRsTu"
  },
  "created_at": "2019-12-27T18:11:19.117Z",
  "period": "daily",
  "resolution": {
    "type": "decision"
  },
  "resolved_at": "2019-12-27T18:11:19.117Z",
  "resolved_by": {
    "deleted": true,
    "email_address": "email_address",
    "name": "name",
    "type": "user_actor",
    "user_id": "user_01WxYzAbCdEfGhJkMnPqRsTu"
  },
  "spend_summary": {
    "actor": {
      "deleted": true,
      "email_address": "email_address",
      "name": "name",
      "type": "user_actor",
      "user_id": "user_01WxYzAbCdEfGhJkMnPqRsTu"
    },
    "amount": "50000",
    "auto_raise": {
      "expires_at": "2019-12-27T18:11:19.117Z",
      "reverts_to": {
        "amount": "50000",
        "type": "amount"
      },
      "spend_limit_increase_request_id": "spend_limit_increase_request_id"
    },
    "currency": "USD",
    "period": "daily",
    "period_to_date_spend": "12050.5",
    "scope": {
      "type": "user",
      "user_id": "user_01WxYzAbCdEfGhJkMnPqRsTu"
    },
    "source": {
      "type": "user",
      "user_id": "user_01WxYzAbCdEfGhJkMnPqRsTu"
    },
    "spend_limit_id": "spend_limit_id"
  },
  "status": "approved",
  "type": "spend_limit_increase_request"
}
```
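
The actor fields and `resolution` each have variants distinguished by `type`, so a client branches on that field before reading the rest. Here is a minimal sketch, assuming the fields have already been extracted from the JSON and that `null` is passed as the literal word. It also assumes the limit that blocked the member equals `amount` minus `increase_amount`, which is inferred from the field descriptions. Both function names and the sample amounts are hypothetical.

```bash
# Hypothetical helper: display label for an actor (actor or resolved_by).
# Usage: actor_label TYPE ID [DELETED NAME]
actor_label() {
  case "$1" in
    scoped_api_key_actor) printf 'API key %s\n' "$2" ;;
    user_actor)
      if [ "$3" = "true" ]; then
        printf 'deleted user %s\n' "$2"
      elif [ "$4" = "null" ]; then
        # Account unavailable or no name set: fall back to the ID.
        printf 'user %s\n' "$2"
      else
        printf '%s\n' "$4"
      fi
      ;;
    *) echo "unknown actor type: $1" >&2; return 1 ;;
  esac
}

# Hypothetical helper: one-line summary of the resolution field.
# Usage: describe_resolution TYPE [AMOUNT INCREASE_AMOUNT CURRENCY]
describe_resolution() {
  case "$1" in
    null) echo "pending" ;;
    # A decision covers both outcomes; the status field tells them apart.
    decision) echo "decided" ;;
    # Assumption: previous limit = amount - increase_amount.
    auto_approval) echo "auto-approved: $(( $2 - $3 )) to $2 minor units of $4" ;;
    *) echo "unknown resolution type: $1" >&2; return 1 ;;
  esac
}

describe_resolution auto_approval 50000 10000 USD   # prints auto-approved: 40000 to 50000 minor units of USD
```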

## Approve Spend Limit Increase Request

**POST** `/v1/organizations/spend_limit_increase_requests/{spend_limit_increase_request_id}/approve`

Approve a pending spend limit increase request.

Writes a per-user spend limit at `amount` for the requester and
transitions the request to `approved`. `period` defaults to the period
the member was blocked on. Anthropic emails the requester unless
`suppress_notification` is set.

### Path parameters

- `spend_limit_increase_request_id: string`

  Tagged ID (`slir_...`) of the spend limit increase request.

### Headers

- `"anthropic-version": optional string`

  The version of the Claude API you want to use.

  Read more in our [versioning guide and version history](https://platform.claude.com/docs/en/api/versioning?sdk=http).

### Body parameters

- `amount: string`

  New per-user spend limit as a non-negative integer decimal string in the minor unit of the organization's billing currency (cents for USD).

- `period: optional BetaSpendLimitPeriod or null`

  Period for the new limit. Defaults to the period the member was blocked on.

  - `"daily"`

  - `"monthly"`

  - `"weekly"`

- `suppress_notification: optional boolean`

  When set, Anthropic does not email the requester.
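
The body parameters above can be assembled so that optional fields are omitted and their defaults apply. This is a minimal sketch, assuming the endpoint takes a JSON body and uses the same headers as the `GET` examples. The function name `approve_increase_request` and its client-side validation are hypothetical.

```bash
# Hypothetical helper: approve a pending request.
# Usage: approve_increase_request ID AMOUNT [PERIOD] [quiet]
approve_increase_request() {
  local id="$1" amount="$2" period="${3:-}" quiet="${4:-}" body

  # amount must be a non-negative integer string in minor units.
  case "$amount" in
    '' | *[!0-9]*) echo "amount must contain only digits" >&2; return 2 ;;
  esac
  body="{\"amount\": \"$amount\""

  # An empty period is omitted, so the period the member was blocked on applies.
  case "$period" in
    '') ;;
    daily | weekly | monthly) body="$body, \"period\": \"$period\"" ;;
    *) echo "period must be daily, weekly, or monthly" >&2; return 2 ;;
  esac

  # The literal word "quiet" skips the email to the requester.
  if [ "$quiet" = "quiet" ]; then
    body="$body, \"suppress_notification\": true"
  fi
  body="$body}"

  # -d makes curl send a POST. Assumption: the body is JSON.
  curl -sS "https://api.anthropic.com/v1/organizations/spend_limit_increase_requests/$id/approve" \
      -H 'Content-Type: application/json' \
      -H 'anthropic-version: 2026-10-21' \
      -H "Authorization: Bearer $ANTHROPIC_API_KEY" \
      -d "$body"
}
```

For example, `approve_increase_request "$SPEND_LIMIT_INCREASE_REQUEST_ID" 50000 monthly quiet` requests a $500.00 monthly limit in a USD organization without emailing the requester. Note that `amount` is the new limit itself, not the size of the increase.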

### Returns

- `type: "spend_limit_increase_request"`

  default: spend_limit_increase_request

- `id: string`

- `actor: BetaSpendLimitIncreaseRequestActor`

  Who submitted the increase request.

  - `BetaSpendLimitUserActor object`

    A user within the organization. `name` and `email_address` are
    null when the underlying account is unavailable or has been deleted;
    `deleted` is true only for deleted accounts.

    - `type: "user_actor"`

      Actor type. Always `user_actor`.

      default: user_actor

    - `deleted: boolean`

      True only when the underlying account has been deleted.

      default: false

    - `email_address: string or null`

      The user's email address. Null when the account is unavailable or has been deleted.

    - `name: string or null`

      The user's current display name. Null when the account is unavailable, has been deleted, or has no name set.

    - `user_id: string`

      Tagged ID of the user.

  - `BetaSpendLimitScopedAPIKeyActor object`

    A scoped Admin API key acting on behalf of the organization.

    - `type: "scoped_api_key_actor"`

      default: scoped_api_key_actor

    - `scoped_api_key_id: string`

- `created_at: string`

  format: date-time

- `period: BetaSpendLimitPeriod`

  - `"daily"`

  - `"monthly"`

  - `"weekly"`

- `resolution: BetaSpendLimitIncreaseRequestResolution or null`

  How the request was resolved, or `null` while it is pending.

  - `BetaSpendLimitIncreaseRequestDecisionResolution object`

    The request was resolved in some way other than automatic approval: an
    approve or deny call to this API, an admin's action in claude.ai, or an
    action by Anthropic.

    - `type: "decision"`

      Always `decision` for this variant.

      default: decision

  - `BetaSpendLimitIncreaseRequestAutoApprovalResolution object`

    The request was approved automatically under the organization's
    auto-approval setting. The member's per-user limit for the request's
    `period` was raised by a fixed amount for the rest of that period. While
    the raise is in place, that limit's `auto_raise` field reports when the
    raise expires.

    - `type: "auto_approval"`

      Always `auto_approval` for this variant.

      default: auto_approval

    - `amount: string`

      The per-user limit the approval set, as a non-negative integer decimal string in the minor unit of `currency`.

    - `currency: string`

      ISO 4217 code of the currency of `amount` and `increase_amount`.

    - `increase_amount: string`

      The amount the approval added to the limit that blocked the member, as a non-negative integer decimal string in the minor unit of `currency`.

- `resolved_at: string or null`

  format: date-time

- `resolved_by: BetaSpendLimitIncreaseRequestResolvedBy or null`

  Who approved or denied the increase request.

  - `BetaSpendLimitUserActor object`

    A user within the organization. `name` and `email_address` are
    null when the underlying account is unavailable or has been deleted;
    `deleted` is true only for deleted accounts.

  - `BetaSpendLimitScopedAPIKeyActor object`

    A scoped Admin API key acting on behalf of the organization.

- `spend_limit: BetaSpendLimit or null`

  A configured spend limit: a cap on metered spend for one scope and period.

  - `type: "spend_limit"`

    Object type. Always `spend_limit`.

    default: spend_limit

  - `id: string`

    Unique tagged ID of the spend limit (`spl_...`).

  - `amount: string or null`

    Limit amount as a non-negative integer decimal string in the minor unit of `currency` (cents for USD): `"50000"` is $500.00. `null` means no numeric cap is configured at this scope; see the effective-limit report (`GET /spend_limits/effective`) for whether a limit applies.

  - `auto_raise: BetaSpendLimitAutoRaise or null`

    Read-only. The automatic raise on this limit, or `null` if it has none. Only a Claude Enterprise member's per-user limit can have one. The raise is set when the member's spend limit increase request is approved automatically, and Anthropic reverts the limit some time after the raise's `expires_at`.

    Setting the limit to a different amount before the revert, through this API or in claude.ai, ends the raise permanently: this field becomes `null` and the limit is not reverted, even if a later write sets the raised amount again. Setting the same amount leaves the raise in place, and the limit still reverts. A later period's automatic approval can start a new raise on the same limit.

    - `expires_at: string`

      RFC 3339 datetime at which the raise expires: the start of the limit's next period. The limit keeps the raised amount until Anthropic reverts it some time later, so this timestamp can be in the past.

      format: date-time

    - `reverts_to: BetaSpendLimitAutoRaiseRevertsTo`

      What the revert does: restore the member's earlier per-user amount, or remove this limit so an inherited one applies again.

      - `BetaSpendLimitAutoRaiseRevertsToAmount object`

        The member had a per-user limit before the raise. The revert restores
        this amount.

        - `type: "amount"`

          Always `amount` for this variant.

          default: amount

        - `amount: string`

          The per-user limit the member had before the raise, as a non-negative integer decimal string in the minor unit of the limit's `currency`.

      - `BetaSpendLimitAutoRaiseRevertsToInherited object`

        The member had no per-user limit for this period before the raise. The
        revert removes this limit, and any inherited limit applies again.

        - `type: "inherited"`

          Always `inherited` for this variant.

          default: inherited

    - `spend_limit_increase_request_id: string`

      Tagged ID (`slir_...`) of the spend limit increase request whose automatic approval set this limit.

  - `created_at: string`

    RFC 3339 datetime at which the spend limit was created.

    format: date-time

  - `currency: string`

    ISO 4217 code of the organization's billing currency; the unit for `amount`.

  - `is_enabled: boolean`

    Read-only. `false` on the `organization` limit when extra usage is switched off for this organization; `amount` is kept and applies again when extra usage is switched back on. Always `true` for other limits.

  - `period: BetaSpendLimitPeriod`

    Length of the window the limit resets over. `amount` caps spend within each period.

  - `scope: BetaSpendLimitUserScope or BetaSpendLimitSeatTierScope or BetaSpendLimitRBACGroupScope or 4 more`

    What the limit applies to. A tagged union on `type`; each variant carries the identifier for its scope.

    - `BetaSpendLimitUserScope object`

      Scope selecting a single member of the organization.

      - `type: "user"`

        Scope type. Always `user` for this scope.

        default: user

      - `user_id: string`

        Tagged ID of the member the spend limit applies to.

    - `BetaSpendLimitSeatTierScope object`

      - `type: "seat_tier"`

        default: seat_tier

      - `seat_tier: string`

    - `BetaSpendLimitRBACGroupScope object`

      - `type: "rbac_group"`

        default: rbac_group

      - `rbac_group_id: string`

    - `BetaSpendLimitOrganizationServiceScope object`

      - `type: "organization_service"`

        default: organization_service

      - `service: string`

    - `BetaSpendLimitOrganizationScope object`

      - `type: "organization"`

        default: organization

    - `BetaSpendLimitWorkspaceScope object`

      Scope selecting one workspace of a Claude Console organization.

      - `type: "workspace"`

        Scope type. Always `workspace` for this scope.

        default: workspace

      - `workspace_id: string`

        Tagged ID of the workspace the spend limit applies to.

    - `BetaSpendLimitUsageTierScope object`

      Scope of the monthly spend cap Anthropic sets for a Claude Console
      organization from its usage tier, or a higher cap Anthropic granted the
      organization. Read-only; its `created_at` and `updated_at` are the
      organization's creation time, so `amount` can change while `updated_at` stays
      the same.

      - `type: "usage_tier"`

        Scope type. Always `usage_tier` for this scope.

        default: usage_tier

  - `updated_at: string`

    RFC 3339 datetime at which the spend limit was last modified.

    format: date-time

- `spend_summary: BetaSpendSummary or null`

  Per-member effective-limit report row (`GET /spend_limits/effective`).

  - `actor: BetaSpendLimitUserActor or BetaSpendLimitScopedAPIKeyActor`

    - `BetaSpendLimitUserActor object`

      A user within the organization. `name` and `email_address` are
      null when the underlying account is unavailable or has been deleted;
      `deleted` is true only for deleted accounts.

    - `BetaSpendLimitScopedAPIKeyActor object`

      A scoped Admin API key acting on behalf of the organization.

  - `amount: string or null`

    Effective limit amount as a non-negative integer decimal string in the minor unit of `currency` (cents for USD). `null` means no limit applies for this row's `period`. Each period resolves independently, so another period may still cap this member.

  - `auto_raise: BetaSpendLimitAutoRaise or null`

    The `auto_raise` of the limit that `spend_limit_id` identifies: `null` unless `source` is the member's own per-user limit (type `user`) and that limit has an automatic raise.

  - `currency: string`

    ISO 4217 code of the organization's billing currency; the unit for `amount` and `period_to_date_spend`.

  - `period: BetaSpendLimitPeriod`

    Period this row's effective limit and spend are reported for.

  - `period_to_date_spend: string`

    The member's spend so far in the current period, as a non-negative decimal string in the minor unit of `currency` (cents for USD). May carry fractional minor units up to three decimal places (e.g. `"12050.5"`), because metered usage is not rounded to whole cents. Reads as `"0"` when the spend reading is temporarily unavailable.

  - `scope: BetaSpendLimitUserScope or BetaSpendLimitSeatTierScope or BetaSpendLimitRBACGroupScope or 4 more`

    - `BetaSpendLimitUserScope object`

      Scope selecting a single member of the organization.

    - `BetaSpendLimitSeatTierScope object`

    - `BetaSpendLimitRBACGroupScope object`

    - `BetaSpendLimitOrganizationServiceScope object`

    - `BetaSpendLimitOrganizationScope object`

    - `BetaSpendLimitWorkspaceScope object`

      Scope selecting one workspace of a Claude Console organization.

    - `BetaSpendLimitUsageTierScope object`

      Scope of the monthly spend cap Anthropic sets for a Claude Console
      organization from its usage tier, or a higher cap Anthropic granted the
      organization. Read-only; its `created_at` and `updated_at` are the
      organization's creation time, so `amount` can change while `updated_at` stays
      the same.

  - `source: BetaSpendLimitUserScope or BetaSpendLimitSeatTierScope or BetaSpendLimitRBACGroupScope or 4 more`

    - `BetaSpendLimitUserScope object`

      Scope selecting a single member of the organization.

    - `BetaSpendLimitSeatTierScope object`

    - `BetaSpendLimitRBACGroupScope object`

    - `BetaSpendLimitOrganizationServiceScope object`

    - `BetaSpendLimitOrganizationScope object`

    - `BetaSpendLimitWorkspaceScope object`

      Scope selecting one workspace of a Claude Console organization.

    - `BetaSpendLimitUsageTierScope object`

      Scope of the monthly spend cap Anthropic sets for a Claude Console
      organization from its usage tier, or a higher cap Anthropic granted the
      organization. Read-only; its `created_at` and `updated_at` are the
      organization's creation time, so `amount` can change while `updated_at` stays
      the same.

  - `spend_limit_id: string`

- `status: BetaSpendLimitIncreaseRequestStatus`

  - `"approved"`

  - `"denied"`

  - `"pending"`
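
Because `amount` can be `null` and `period_to_date_spend` can carry fractional minor units, computing a member's remaining budget from `spend_summary` needs some care. The following is a minimal sketch: `remaining_headroom` is a hypothetical helper, and clamping the result at zero is an assumption about how a client might want to treat overspend.

```python
from decimal import Decimal
from typing import Optional


def remaining_headroom(summary: dict) -> Optional[Decimal]:
    """Hypothetical helper: minor units left in this row's period."""
    if summary["amount"] is None:
        # No limit for this period; another period may still cap the member.
        return None
    # Decimal keeps fractional minor units such as "12050.5" exact.
    remaining = Decimal(summary["amount"]) - Decimal(summary["period_to_date_spend"])
    # Assumption: report zero rather than a negative value if spend exceeds the limit.
    return max(remaining, Decimal(0))


summary = {"amount": "50000", "period_to_date_spend": "12050.5"}
print(remaining_headroom(summary))  # 37949.5
```

A spend of `"0"` may mean the reading is temporarily unavailable, so a full-headroom result is best treated as an upper bound.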

### Errors

Any method can also return the general [HTTP errors](https://platform.claude.com/docs/en/api/errors?sdk=http).

Each code below is the value of `error.details.error_code` in the response body.

- `sandbox_egress_restricted` (HTTP status 403)

  The request came from a Claude sandbox with restricted network access, and such sandboxes cannot call this endpoint. Send the request from outside the sandbox, or from a sandbox with unrestricted network access.
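
A client can branch on this code by walking the `error.details.error_code` path. This is a minimal sketch: `get_error_code` is a hypothetical helper, the sample body is trimmed to that path, and it assumes some error bodies may omit `details` or may not be JSON.

```python
import json
from typing import Optional


def get_error_code(body: str) -> Optional[str]:
    """Hypothetical helper: return error.details.error_code, or None if absent."""
    try:
        node = json.loads(body)
    except ValueError:
        # Assumption: an intermediary could return a non-JSON body.
        return None
    for key in ("error", "details", "error_code"):
        if not isinstance(node, dict):
            return None  # A level of the path is missing.
        node = node.get(key)
    return node if isinstance(node, str) else None


# Illustrative body containing only the documented path.
body = '{"error": {"details": {"error_code": "sandbox_egress_restricted"}}}'
print(get_error_code(body))  # sandbox_egress_restricted
```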

### Example

```bash
curl "https://api.anthropic.com/v1/organizations/spend_limit_increase_requests/$SPEND_LIMIT_INCREASE_REQUEST_ID/approve" \
    -H 'Content-Type: application/json' \
    -H 'anthropic-version: 2026-10-21' \
    -H "Authorization: Bearer $ANTHROPIC_API_KEY" \
    -d '{
          "amount": "50000",
          "period": "monthly"
        }'
```
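
The same call can be assembled with the Python standard library. This sketch assumes a USD organization, where `"50000"` cents is $500.00; `to_cents`, `build_approve_request`, and the `slir_example` ID are hypothetical. The URL, headers, and body fields mirror the curl example.

```python
import json
import urllib.parse
import urllib.request
from decimal import Decimal

BASE = "https://api.anthropic.com/v1/organizations/spend_limit_increase_requests"


def to_cents(dollars: str) -> str:
    """Hypothetical helper. Assumes USD, i.e. 100 minor units per major unit."""
    cents = Decimal(dollars) * 100
    if cents < 0 or cents != cents.to_integral_value():
        raise ValueError("amount must be a non-negative whole number of cents")
    return str(int(cents))


def build_approve_request(request_id, api_key, dollars, period):
    """Hypothetical helper: build (but do not send) the approve call."""
    url = f"{BASE}/{urllib.parse.quote(request_id, safe='')}/approve"
    body = json.dumps({"amount": to_cents(dollars), "period": period})
    headers = {
        "Content-Type": "application/json",
        "anthropic-version": "2026-10-21",
        "Authorization": f"Bearer {api_key}",
    }
    return urllib.request.Request(url, data=body.encode(), headers=headers, method="POST")


# "slir_example" and the key are placeholders.
req = build_approve_request("slir_example", "placeholder-key", "500.00", "monthly")
print(req.data.decode())  # {"amount": "50000", "period": "monthly"}
```

Passing `req` to `urllib.request.urlopen` would send the request.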

#### Response (200)

```json
{
  "id": "id",
  "actor": {
    "deleted": true,
    "email_address": "email_address",
    "name": "name",
    "type": "user_actor",
    "user_id": "user_01WxYzAbCdEfGhJkMnPqRsTu"
  },
  "created_at": "2019-12-27T18:11:19.117Z",
  "period": "daily",
  "resolution": {
    "type": "decision"
  },
  "resolved_at": "2019-12-27T18:11:19.117Z",
  "resolved_by": {
    "deleted": true,
    "email_address": "email_address",
    "name": "name",
    "type": "user_actor",
    "user_id": "user_01WxYzAbCdEfGhJkMnPqRsTu"
  },
  "spend_limit": {
    "id": "id",
    "amount": "50000",
    "auto_raise": {
      "expires_at": "2019-12-27T18:11:19.117Z",
      "reverts_to": {
        "amount": "50000",
        "type": "amount"
      },
      "spend_limit_increase_request_id": "spend_limit_increase_request_id"
    },
    "created_at": "2019-12-27T18:11:19.117Z",
    "currency": "USD",
    "is_enabled": true,
    "period": "daily",
    "scope": {
      "type": "user",
      "user_id": "user_01WxYzAbCdEfGhJkMnPqRsTu"
    },
    "type": "spend_limit",
    "updated_at": "2019-12-27T18:11:19.117Z"
  },
  "spend_summary": {
    "actor": {
      "deleted": true,
      "email_address": "email_address",
      "name": "name",
      "type": "user_actor",
      "user_id": "user_01WxYzAbCdEfGhJkMnPqRsTu"
    },
    "amount": "50000",
    "auto_raise": {
      "expires_at": "2019-12-27T18:11:19.117Z",
      "reverts_to": {
        "amount": "50000",
        "type": "amount"
      },
      "spend_limit_increase_request_id": "spend_limit_increase_request_id"
    },
    "currency": "USD",
    "period": "daily",
    "period_to_date_spend": "12050.5",
    "scope": {
      "type": "user",
      "user_id": "user_01WxYzAbCdEfGhJkMnPqRsTu"
    },
    "source": {
      "type": "user",
      "user_id": "user_01WxYzAbCdEfGhJkMnPqRsTu"
    },
    "spend_limit_id": "spend_limit_id"
  },
  "status": "approved",
  "type": "spend_limit_increase_request"
}
```

## Deny Spend Limit Increase Request

**POST** `/v1/organizations/spend_limit_increase_requests/{spend_limit_increase_request_id}/deny`

Deny a pending spend limit increase request.

Denying an already-`denied` request is idempotent; denying an already-`approved`
request returns 400. Anthropic emails the requester unless
`suppress_notification` is set.
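
These rules can be modeled as a small state table, which may help when deciding whether a retry is safe. `expected_deny_outcome` is a hypothetical local model rather than server logic.

```python
def expected_deny_outcome(status: str) -> tuple:
    """Hypothetical model: (HTTP error status or None, request status) after a deny call."""
    if status == "pending":
        return (None, "denied")
    if status == "denied":
        # Deny is idempotent on `denied`.
        return (None, "denied")
    if status == "approved":
        # An approved request cannot be denied, so its status is unchanged.
        return (400, "approved")
    raise ValueError(f"unknown status: {status}")


print(expected_deny_outcome("approved"))  # (400, 'approved')
```

Under this model, retrying a deny after a timeout leaves the request in the same state, while a 400 suggests it was approved in the meantime.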

### Path parameters

- `spend_limit_increase_request_id: string`

  ID of the spend limit increase request.

### Headers

- `"anthropic-version": optional string`

  The version of the Claude API you want to use.

  Read more about [versioning and our version history](https://platform.claude.com/docs/en/api/versioning?sdk=http).

### Body parameters

- `suppress_notification: optional boolean`

  When set, Anthropic does not email the requester about the denial.

### Returns

- `BetaSpendLimitIncreaseRequest object`

  - `type: "spend_limit_increase_request"`

    default: spend_limit_increase_request

  - `id: string`

  - `actor: BetaSpendLimitIncreaseRequestActor`

    Who submitted the increase request.

    - `BetaSpendLimitUserActor object`

      A user within the organization. `name` and `email_address` are
      null when the underlying account is unavailable or has been deleted;
      `deleted` is true only for deleted accounts.

      - `type: "user_actor"`

        Actor type. Always `user_actor`.

        default: user_actor

      - `deleted: boolean`

        True only when the underlying account has been deleted.

        default: false

      - `email_address: string or null`

        The user's email address. Null when the account is unavailable or has been deleted.

      - `name: string or null`

        The user's current display name. Null when the account is unavailable, has been deleted, or has no name set.

      - `user_id: string`

        Tagged ID of the user.

    - `BetaSpendLimitScopedAPIKeyActor object`

      A scoped Admin API key acting on behalf of the organization.

      - `type: "scoped_api_key_actor"`

        default: scoped_api_key_actor

      - `scoped_api_key_id: string`

  - `created_at: string`

    format: date-time

  - `period: BetaSpendLimitPeriod`

    - `"daily"`

    - `"monthly"`

    - `"weekly"`

  - `resolution: BetaSpendLimitIncreaseRequestResolution or null`

    How the request was resolved, or `null` while it is pending.

    - `BetaSpendLimitIncreaseRequestDecisionResolution object`

      The request was resolved in some way other than automatic approval: an
      approve or deny call to this API, an admin's action in claude.ai, or an
      action by Anthropic.

      - `type: "decision"`

        Always `decision` for this variant.

        default: decision

    - `BetaSpendLimitIncreaseRequestAutoApprovalResolution object`

      The request was approved automatically under the organization's
      auto-approval setting. The member's per-user limit for the request's
      `period` was raised by a fixed amount for the rest of that period. While
      the raise is in place, that limit's `auto_raise` field says when it
      expires.

      - `type: "auto_approval"`

        Always `auto_approval` for this variant.

        default: auto_approval

      - `amount: string`

        The per-user limit the approval set, as a non-negative integer decimal string in the minor unit of `currency`.

      - `currency: string`

        ISO 4217 code of the currency of `amount` and `increase_amount`.

      - `increase_amount: string`

        The amount the approval added to the limit that blocked the member, as a non-negative integer decimal string in the minor unit of `currency`.

  - `resolved_at: string or null`

    format: date-time

  - `resolved_by: BetaSpendLimitIncreaseRequestResolvedBy or null`

    Who approved or denied the increase request.

    - `BetaSpendLimitUserActor object`

      A user within the organization. `name` and `email_address` are
      null when the underlying account is unavailable or has been deleted;
      `deleted` is true only for deleted accounts.

    - `BetaSpendLimitScopedAPIKeyActor object`

      A scoped Admin API key acting on behalf of the organization.

  - `spend_summary: BetaSpendSummary or null`

    Per-member effective-limit report row (`GET /spend_limits/effective`).

    - `actor: BetaSpendLimitUserActor or BetaSpendLimitScopedAPIKeyActor`

      - `BetaSpendLimitUserActor object`

        A user within the organization. `name` and `email_address` are
        null when the underlying account is unavailable or has been deleted;
        `deleted` is true only for deleted accounts.

      - `BetaSpendLimitScopedAPIKeyActor object`

        A scoped Admin API key acting on behalf of the organization.

    - `amount: string or null`

      Effective limit amount as a non-negative integer decimal string in the minor unit of `currency` (cents for USD). `null` means no limit applies for this row's `period`. Each period resolves independently, so another period may still cap this member.

    - `auto_raise: BetaSpendLimitAutoRaise or null`

      The `auto_raise` of the limit that `spend_limit_id` identifies: `null` unless `source` is the member's own per-user limit (type `user`) and that limit has an automatic raise.

      - `expires_at: string`

        RFC 3339 datetime at which the raise expires: the start of the limit's next period. The limit keeps the raised amount until Anthropic reverts it, which happens some time after expiry, so this value can be in the past.

        format: date-time

      - `reverts_to: BetaSpendLimitAutoRaiseRevertsTo`

        What the revert does: restore the member's earlier per-user amount, or remove this limit so an inherited one applies again.

        - `BetaSpendLimitAutoRaiseRevertsToAmount object`

          The member had a per-user limit before the raise. The revert restores
          this amount.

          - `type: "amount"`

            Always `amount` for this variant.

            default: amount

          - `amount: string`

            The per-user limit the member had before the raise, as a non-negative integer decimal string in the minor unit of the limit's `currency`.

        - `BetaSpendLimitAutoRaiseRevertsToInherited object`

          The member had no per-user limit for this period before the raise. The
          revert removes this limit, and any inherited limit applies again.

          - `type: "inherited"`

            Always `inherited` for this variant.

            default: inherited

      - `spend_limit_increase_request_id: string`

        Tagged ID (`slir_...`) of the spend limit increase request whose automatic approval set this limit.

    - `currency: string`

      ISO 4217 code of the organization's billing currency; the unit for `amount` and `period_to_date_spend`.

    - `period: BetaSpendLimitPeriod`

      Period this row's effective limit and spend are reported for.

    - `period_to_date_spend: string`

      The member's spend so far in the current period, as a non-negative decimal string in the minor unit of `currency` (cents for USD). May carry fractional minor units up to three decimal places (e.g. `"12050.5"`), because metered usage is not rounded to whole cents. Reads as `"0"` when the spend reading is temporarily unavailable.

    - `scope: BetaSpendLimitUserScope or BetaSpendLimitSeatTierScope or BetaSpendLimitRBACGroupScope or 4 more`

      - `BetaSpendLimitUserScope object`

        Scope selecting a single member of the organization.

        - `type: "user"`

          Scope type. Always `user` for this scope.

          default: user

        - `user_id: string`

          Tagged ID of the member the spend limit applies to.

      - `BetaSpendLimitSeatTierScope object`

        - `type: "seat_tier"`

          default: seat_tier

        - `seat_tier: string`

      - `BetaSpendLimitRBACGroupScope object`

        - `type: "rbac_group"`

          default: rbac_group

        - `rbac_group_id: string`

      - `BetaSpendLimitOrganizationServiceScope object`

        - `type: "organization_service"`

          default: organization_service

        - `service: string`

      - `BetaSpendLimitOrganizationScope object`

        - `type: "organization"`

          default: organization

      - `BetaSpendLimitWorkspaceScope object`

        Scope selecting one workspace of a Claude Console organization.

        - `type: "workspace"`

          Scope type. Always `workspace` for this scope.

          default: workspace

        - `workspace_id: string`

          Tagged ID of the workspace the spend limit applies to.

      - `BetaSpendLimitUsageTierScope object`

        Scope of the monthly spend cap Anthropic sets for a Claude Console
        organization from its usage tier, or a higher cap Anthropic granted the
        organization. Read-only; its `created_at` and `updated_at` are the
        organization's creation time, so `amount` can change while `updated_at` stays
        the same.

        - `type: "usage_tier"`

          Scope type. Always `usage_tier` for this scope.

          default: usage_tier

    - `source: BetaSpendLimitUserScope or BetaSpendLimitSeatTierScope or BetaSpendLimitRBACGroupScope or 4 more`

      - `BetaSpendLimitUserScope object`

        Scope selecting a single member of the organization.

      - `BetaSpendLimitSeatTierScope object`

      - `BetaSpendLimitRBACGroupScope object`

      - `BetaSpendLimitOrganizationServiceScope object`

      - `BetaSpendLimitOrganizationScope object`

      - `BetaSpendLimitWorkspaceScope object`

        Scope selecting one workspace of a Claude Console organization.

      - `BetaSpendLimitUsageTierScope object`

        Scope of the monthly spend cap Anthropic sets for a Claude Console
        organization from its usage tier, or a higher cap Anthropic granted the
        organization. Read-only; its `created_at` and `updated_at` are the
        organization's creation time, so `amount` can change while `updated_at` stays
        the same.

    - `spend_limit_id: string`

  - `status: BetaSpendLimitIncreaseRequestStatus`

    - `"approved"`

    - `"denied"`

    - `"pending"`
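
`scope` and `source` share the same tagged union, so one lookup on `type` can handle both. This sketch maps each variant listed above to its identifier field; `SCOPE_ID_FIELD`, `scope_label`, and the label format are hypothetical, and passing unknown types through unchanged is an assumption.

```python
# Identifier field per scope type; None means the variant carries only `type`.
SCOPE_ID_FIELD = {
    "user": "user_id",
    "seat_tier": "seat_tier",
    "rbac_group": "rbac_group_id",
    "organization_service": "service",
    "organization": None,
    "workspace": "workspace_id",
    "usage_tier": None,
}


def scope_label(scope: dict) -> str:
    """Hypothetical helper: render a scope as "type" or "type:identifier"."""
    # Assumption: an unrecognized type falls back to its bare name.
    field = SCOPE_ID_FIELD.get(scope["type"])
    return scope["type"] if field is None else f"{scope['type']}:{scope[field]}"


print(scope_label({"type": "user", "user_id": "user_01WxYzAbCdEfGhJkMnPqRsTu"}))
# user:user_01WxYzAbCdEfGhJkMnPqRsTu
print(scope_label({"type": "organization"}))  # organization
```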

### Errors

Any method can also return the general [HTTP errors](https://platform.claude.com/docs/en/api/errors?sdk=http).

Each code below is the value of `error.details.error_code` in the response body.

- `sandbox_egress_restricted` (HTTP status 403)

  The request came from a Claude sandbox with restricted network access, and such sandboxes cannot call this endpoint. Send the request from outside the sandbox, or from a sandbox with unrestricted network access.

### Example

```bash
curl "https://api.anthropic.com/v1/organizations/spend_limit_increase_requests/$SPEND_LIMIT_INCREASE_REQUEST_ID/deny" \
    -H 'Content-Type: application/json' \
    -H 'anthropic-version: 2026-10-21' \
    -H "Authorization: Bearer $ANTHROPIC_API_KEY" \
    -d '{}'
```
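
The curl example sends an empty body, so the requester is emailed. The sketch below shows how `suppress_notification` might be added; `build_deny_request`, its `notify` parameter, and the `slir_example` ID are hypothetical, and it assumes that sending `true` is what suppresses the email.

```python
import json
import urllib.parse
import urllib.request

BASE = "https://api.anthropic.com/v1/organizations/spend_limit_increase_requests"


def build_deny_request(request_id, api_key, notify=True):
    """Hypothetical helper: build (but do not send) the deny call."""
    url = f"{BASE}/{urllib.parse.quote(request_id, safe='')}/deny"
    # Assumption: `true` suppresses the email; omit the field to keep it.
    body = {} if notify else {"suppress_notification": True}
    headers = {
        "Content-Type": "application/json",
        "anthropic-version": "2026-10-21",
        "Authorization": f"Bearer {api_key}",
    }
    return urllib.request.Request(
        url, data=json.dumps(body).encode(), headers=headers, method="POST"
    )


# "slir_example" and the key are placeholders.
req = build_deny_request("slir_example", "placeholder-key", notify=False)
print(req.data.decode())  # {"suppress_notification": true}
```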

#### Response (200)

```json
{
  "id": "id",
  "actor": {
    "deleted": true,
    "email_address": "email_address",
    "name": "name",
    "type": "user_actor",
    "user_id": "user_01WxYzAbCdEfGhJkMnPqRsTu"
  },
  "created_at": "2019-12-27T18:11:19.117Z",
  "period": "daily",
  "resolution": {
    "type": "decision"
  },
  "resolved_at": "2019-12-27T18:11:19.117Z",
  "resolved_by": {
    "deleted": true,
    "email_address": "email_address",
    "name": "name",
    "type": "user_actor",
    "user_id": "user_01WxYzAbCdEfGhJkMnPqRsTu"
  },
  "spend_summary": {
    "actor": {
      "deleted": true,
      "email_address": "email_address",
      "name": "name",
      "type": "user_actor",
      "user_id": "user_01WxYzAbCdEfGhJkMnPqRsTu"
    },
    "amount": "50000",
    "auto_raise": {
      "expires_at": "2019-12-27T18:11:19.117Z",
      "reverts_to": {
        "amount": "50000",
        "type": "amount"
      },
      "spend_limit_increase_request_id": "spend_limit_increase_request_id"
    },
    "currency": "USD",
    "period": "daily",
    "period_to_date_spend": "12050.5",
    "scope": {
      "type": "user",
      "user_id": "user_01WxYzAbCdEfGhJkMnPqRsTu"
    },
    "source": {
      "type": "user",
      "user_id": "user_01WxYzAbCdEfGhJkMnPqRsTu"
    },
    "spend_limit_id": "spend_limit_id"
  },
  "status": "approved",
  "type": "spend_limit_increase_request"
}
```

## Domain types

### Beta Spend Limit Increase Request

- `BetaSpendLimitIncreaseRequest object`

  - `type: "spend_limit_increase_request"`

    default: spend_limit_increase_request

  - `id: string`

  - `actor: BetaSpendLimitIncreaseRequestActor`

    Who submitted the increase request.

    - `BetaSpendLimitUserActor object`

      A user within the organization. `name` and `email_address` are
      null when the underlying account is unavailable or has been deleted;
      `deleted` is true only for deleted accounts.

      - `type: "user_actor"`

        Actor type. Always `user_actor`.

        default: user_actor

      - `deleted: boolean`

        True only when the underlying account has been deleted.

        default: false

      - `email_address: string or null`

        The user's email address. Null when the account is unavailable or has been deleted.

      - `name: string or null`

        The user's current display name. Null when the account is unavailable, has been deleted, or has no name set.

      - `user_id: string`

        Tagged ID of the user.

    - `BetaSpendLimitScopedAPIKeyActor object`

      A scoped Admin API key acting on behalf of the organization.

      - `type: "scoped_api_key_actor"`

        default: scoped_api_key_actor

      - `scoped_api_key_id: string`

  - `created_at: string`

    format: date-time

  - `period: BetaSpendLimitPeriod`

    - `"daily"`

    - `"monthly"`

    - `"weekly"`

  - `resolution: BetaSpendLimitIncreaseRequestResolution or null`

    How the request was resolved, or `null` while it is pending.

    - `BetaSpendLimitIncreaseRequestDecisionResolution object`

      The request was resolved in some way other than automatic approval: an
      approve or deny call to this API, an admin's action in claude.ai, or an
      action by Anthropic.

      - `type: "decision"`

        Always `decision` for this variant.

        default: decision

    - `BetaSpendLimitIncreaseRequestAutoApprovalResolution object`

      The request was approved automatically under the organization's
      auto-approval setting. The member's per-user limit for the request's
      `period` was raised by a fixed amount for the rest of that period. While
      the raise is in place, that limit's `auto_raise` field says when it
      expires.

      - `type: "auto_approval"`

        Always `auto_approval` for this variant.

        default: auto_approval

      - `amount: string`

        The per-user limit the approval set, as a non-negative integer decimal string in the minor unit of `currency`.

      - `currency: string`

        ISO 4217 code of the currency of `amount` and `increase_amount`.

      - `increase_amount: string`

        The amount the approval added to the limit that blocked the member, as a non-negative integer decimal string in the minor unit of `currency`.

  - `resolved_at: string or null`

    format: date-time

  - `resolved_by: BetaSpendLimitIncreaseRequestResolvedBy or null`

    Who approved or denied the increase request.

    - `BetaSpendLimitUserActor object`

      A user within the organization. `name` and `email_address` are
      null when the underlying account is unavailable or has been deleted;
      `deleted` is true only for deleted accounts.

    - `BetaSpendLimitScopedAPIKeyActor object`

      A scoped Admin API key acting on behalf of the organization.

  - `spend_summary: BetaSpendSummary or null`

    Per-member effective-limit report row (`GET /spend_limits/effective`).

    - `actor: BetaSpendLimitUserActor or BetaSpendLimitScopedAPIKeyActor`

      - `BetaSpendLimitUserActor object`

        A user within the organization. `name` and `email_address` are
        null when the underlying account is unavailable or has been deleted;
        `deleted` is true only for deleted accounts.

      - `BetaSpendLimitScopedAPIKeyActor object`

        A scoped Admin API key acting on behalf of the organization.

    - `amount: string or null`

      Effective limit amount as a non-negative integer decimal string in the minor unit of `currency` (cents for USD). `null` means no limit applies for this row's `period`. Each period resolves independently, so another period may still cap this member.

    - `auto_raise: BetaSpendLimitAutoRaise or null`

      The `auto_raise` of the limit that `spend_limit_id` identifies: `null` unless `source` is the member's own per-user limit (type `user`) and that limit has an automatic raise.

      - `expires_at: string`

        RFC 3339 datetime at which the raise expires: the start of the limit's next period. The limit keeps the raised amount until Anthropic reverts it, which happens some time after expiry, so this value can be in the past.

        format: date-time

      - `reverts_to: BetaSpendLimitAutoRaiseRevertsTo`

        What the revert does: restore the member's earlier per-user amount, or remove this limit so an inherited one applies again.

        - `BetaSpendLimitAutoRaiseRevertsToAmount object`

          The member had a per-user limit before the raise. The revert restores
          this amount.

          - `type: "amount"`

            Always `amount` for this variant.

            default: amount

          - `amount: string`

            The per-user limit the member had before the raise, as a non-negative integer decimal string in the minor unit of the limit's `currency`.

        - `BetaSpendLimitAutoRaiseRevertsToInherited object`

          The member had no per-user limit for this period before the raise. The
          revert removes this limit, and any inherited limit applies again.

          - `type: "inherited"`

            Always `inherited` for this variant.

            default: inherited

      - `spend_limit_increase_request_id: string`

        Tagged ID (`slir_...`) of the spend limit increase request whose automatic approval set this limit.

    - `currency: string`

      ISO 4217 code of the organization's billing currency; the unit for `amount` and `period_to_date_spend`.

    - `period: BetaSpendLimitPeriod`

      Period this row's effective limit and spend are reported for.

    - `period_to_date_spend: string`

      The member's spend so far in the current period, as a non-negative decimal string in the minor unit of `currency` (cents for USD). May carry fractional minor units up to three decimal places (e.g. `"12050.5"`), because metered usage is not rounded to whole cents. Reads as `"0"` when the spend reading is temporarily unavailable.

    - `scope: BetaSpendLimitUserScope or BetaSpendLimitSeatTierScope or BetaSpendLimitRBACGroupScope or 4 more`

      - `BetaSpendLimitUserScope object`

        Scope selecting a single member of the organization.

        - `type: "user"`

          Scope type. Always `user` for this scope.

          default: user

        - `user_id: string`

          Tagged ID of the member the spend limit applies to.

      - `BetaSpendLimitSeatTierScope object`

        - `type: "seat_tier"`

          default: seat_tier

        - `seat_tier: string`

      - `BetaSpendLimitRBACGroupScope object`

        - `type: "rbac_group"`

          default: rbac_group

        - `rbac_group_id: string`

      - `BetaSpendLimitOrganizationServiceScope object`

        - `type: "organization_service"`

          default: organization_service

        - `service: string`

      - `BetaSpendLimitOrganizationScope object`

        - `type: "organization"`

          default: organization

      - `BetaSpendLimitWorkspaceScope object`

        Scope selecting one workspace of a Claude Console organization.

        - `type: "workspace"`

          Scope type. Always `workspace` for this scope.

          default: workspace

        - `workspace_id: string`

          Tagged ID of the workspace the spend limit applies to.

      - `BetaSpendLimitUsageTierScope object`

        Scope of the monthly spend cap Anthropic sets for a Claude Console
        organization from its usage tier, or a higher cap Anthropic granted the
        organization. Read-only; its `created_at` and `updated_at` are the
        organization's creation time, so `amount` can change while `updated_at` stays
        the same.

        - `type: "usage_tier"`

          Scope type. Always `usage_tier` for this scope.

          default: usage_tier

    - `source: BetaSpendLimitUserScope or BetaSpendLimitSeatTierScope or BetaSpendLimitRBACGroupScope or 4 more`

      - `BetaSpendLimitUserScope object`

        Scope selecting a single member of the organization.

      - `BetaSpendLimitSeatTierScope object`

      - `BetaSpendLimitRBACGroupScope object`

      - `BetaSpendLimitOrganizationServiceScope object`

      - `BetaSpendLimitOrganizationScope object`

      - `BetaSpendLimitWorkspaceScope object`

        Scope selecting one workspace of a Claude Console organization.

      - `BetaSpendLimitUsageTierScope object`

        Scope of the monthly spend cap Anthropic sets for a Claude Console
        organization from its usage tier, or a higher cap Anthropic granted the
        organization. Read-only; its `created_at` and `updated_at` are the
        organization's creation time, so `amount` can change while `updated_at` stays
        the same.

    - `spend_limit_id: string`

  - `status: BetaSpendLimitIncreaseRequestStatus`

    - `"approved"`

    - `"denied"`

    - `"pending"`
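
An `auto_raise` can still be present after `expires_at`, and its `reverts_to` has two variants. This minimal sketch reads both; `describe_auto_raise` and its output keys are hypothetical, and it assumes timestamps use the `Z`-suffixed form shown in the example responses.

```python
from datetime import datetime, timezone


def describe_auto_raise(auto_raise, now):
    """Hypothetical helper: summarize a raise and what its revert will do."""
    if auto_raise is None:
        return None  # No automatic raise on this limit.
    # Assumption: "Z"-suffixed UTC; older Pythons need an explicit offset.
    expires = datetime.fromisoformat(auto_raise["expires_at"].replace("Z", "+00:00"))
    target = auto_raise["reverts_to"]
    return {
        # Expired but still reported: the raised amount applies until the revert.
        "awaiting_revert": expires <= now,
        # None means the limit is removed and any inherited limit applies again.
        "reverts_to_amount": target["amount"] if target["type"] == "amount" else None,
    }


raise_info = {
    "expires_at": "2019-12-27T18:11:19.117Z",
    "reverts_to": {"type": "amount", "amount": "50000"},
}
print(describe_auto_raise(raise_info, datetime(2020, 1, 1, tzinfo=timezone.utc)))
# {'awaiting_revert': True, 'reverts_to_amount': '50000'}
```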

### Beta Spend Limit Increase Request Actor

- `BetaSpendLimitIncreaseRequestActor = BetaSpendLimitUserActor or BetaSpendLimitScopedAPIKeyActor`

  Who submitted the increase request.

  - `BetaSpendLimitUserActor object`

    A user within the organization. `name` and `email_address` are
    null when the underlying account is unavailable or has been deleted;
    `deleted` is true only for deleted accounts.

    - `type: "user_actor"`

      Actor type. Always `user_actor`.

      default: user_actor

    - `deleted: boolean`

      True only when the underlying account has been deleted.

      default: false

    - `email_address: string or null`

      The user's email address. Null when the account is unavailable or has been deleted.

    - `name: string or null`

      The user's current display name. Null when the account is unavailable, has been deleted, or has no name set.

    - `user_id: string`

      Tagged ID of the user.

  - `BetaSpendLimitScopedAPIKeyActor object`

    A scoped Admin API key acting on behalf of the organization.

    - `type: "scoped_api_key_actor"`

      default: scoped_api_key_actor

    - `scoped_api_key_id: string`
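
Since `name` and `email_address` can both be null, a display label needs a fallback. This is one possible approach: `actor_label`, the fallback order (name, then email, then ID), and the label text are assumptions, not part of the API.

```python
def actor_label(actor: dict) -> str:
    """Hypothetical helper: a human-readable label for either actor variant."""
    if actor["type"] == "scoped_api_key_actor":
        return f"API key {actor['scoped_api_key_id']}"
    # Assumed fallback order: name, then email address, then the tagged user ID.
    label = actor["name"] or actor["email_address"] or actor["user_id"]
    # Null fields alone do not imply deletion; only `deleted` does.
    return f"{label} (deleted)" if actor["deleted"] else label


deleted_user = {
    "type": "user_actor",
    "deleted": True,
    "email_address": None,
    "name": None,
    "user_id": "user_01WxYzAbCdEfGhJkMnPqRsTu",
}
print(actor_label(deleted_user))  # user_01WxYzAbCdEfGhJkMnPqRsTu (deleted)
```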

### Beta Spend Limit Increase Request Auto Approval Resolution

- `BetaSpendLimitIncreaseRequestAutoApprovalResolution object`

  The request was approved automatically under the organization's
  auto-approval setting. The member's per-user limit for the request's
  `period` was raised by a fixed amount for the rest of that period. While
  the raise is in place, that limit's `auto_raise` field says when it
  expires.

  - `type: "auto_approval"`

    Always `auto_approval` for this variant.

    default: auto_approval

  - `amount: string`

    The per-user limit the approval set, as a non-negative integer decimal string in the minor unit of `currency`.

  - `currency: string`

    ISO 4217 code of the currency of `amount` and `increase_amount`.

  - `increase_amount: string`

    The amount the approval added to the limit that blocked the member, as a non-negative integer decimal string in the minor unit of `currency`.
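
Reading the two amount fields together suggests that the earlier limit equals `amount` minus `increase_amount`. The sketch below assumes that relationship holds; `limit_before_raise` is a hypothetical helper and the sample values are illustrative.

```python
def limit_before_raise(resolution: dict) -> int:
    """Hypothetical helper: the earlier limit, in minor units of `currency`."""
    # Assumption: amount = earlier limit + increase_amount.
    # Both fields are integer decimal strings, so int() parses them exactly.
    return int(resolution["amount"]) - int(resolution["increase_amount"])


# Illustrative values only.
resolution = {
    "type": "auto_approval",
    "amount": "60000",
    "currency": "USD",
    "increase_amount": "10000",
}
print(limit_before_raise(resolution))  # 50000
```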

### Beta Spend Limit Increase Request Decision Resolution

- `BetaSpendLimitIncreaseRequestDecisionResolution object`

  The request was resolved in some way other than automatic approval: an
  approve or deny call to this API, an admin's action in claude.ai, or an
  action by Anthropic.

  - `type: "decision"`

    Always `decision` for this variant.

    default: decision

### Beta Spend Limit Increase Request Resolution

- `BetaSpendLimitIncreaseRequestResolution = BetaSpendLimitIncreaseRequestDecisionResolution or BetaSpendLimitIncreaseRequestAutoApprovalResolution`

  How the request was resolved: `auto_approval` when it was approved automatically under the organization's auto-approval setting, and `decision` for every other resolution (an approve or deny call to this API, an admin's action in claude.ai, or an action by Anthropic).

  - `BetaSpendLimitIncreaseRequestDecisionResolution object`

    The request was resolved in some way other than automatic approval: an
    approve or deny call to this API, an admin's action in claude.ai, or an
    action by Anthropic.

    - `type: "decision"`

      Always `decision` for this variant.

      default: decision

  - `BetaSpendLimitIncreaseRequestAutoApprovalResolution object`

    The request was approved automatically under the organization's
    auto-approval setting. The member's per-user limit for the request's
    `period` was raised by a fixed amount for the rest of that period. While
    the raise is in place, that limit's `auto_raise` field says when it
    expires.

    - `type: "auto_approval"`

      Always `auto_approval` for this variant.

      default: auto_approval

    - `amount: string`

      The per-user limit the approval set, as a non-negative integer decimal string in the minor unit of `currency`.

    - `currency: string`

      ISO 4217 code of the currency of `amount` and `increase_amount`.

    - `increase_amount: string`

      The amount the approval added to the limit that blocked the member, as a non-negative integer decimal string in the minor unit of `currency`.
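
The two variants can be told apart by `type`. The `decision` variant has no other fields, so the outcome (approved or denied) has to come from the request's `status`. A minimal sketch, assuming the request has already been parsed from JSON into a dictionary; the function name and output wording are hypothetical.

```python
from typing import Optional


def describe_resolution(status: str, resolution: Optional[dict]) -> str:
    """Summarize a request's resolution (hypothetical helper)."""
    if resolution is None:
        # The request's `resolution` field is null while it is pending.
        return "pending"
    kind = resolution["type"]
    if kind == "auto_approval":
        increase = resolution["increase_amount"]
        return f"auto-approved: +{increase} {resolution['currency']} minor units"
    if kind == "decision":
        # This variant carries no outcome, so use the request's status.
        return f"{status} by decision"
    # Fail loudly on a type this sketch does not know about.
    raise ValueError(f"unknown resolution type: {kind}")


print(describe_resolution("denied", {"type": "decision"}))  # denied by decision
```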

### Beta Spend Limit Increase Request Resolved By

- `BetaSpendLimitIncreaseRequestResolvedBy = BetaSpendLimitUserActor or BetaSpendLimitScopedAPIKeyActor`

  Who approved or denied the increase request.

  - `BetaSpendLimitUserActor object`

    A user within the organization. `name` and `email_address` are
    null when the underlying account is unavailable or has been deleted;
    `deleted` is true only for deleted accounts.

    - `type: "user_actor"`

      Actor type. Always `user_actor`.

      default: user_actor

    - `deleted: boolean`

      True only when the underlying account has been deleted.

      default: false

    - `email_address: string or null`

      The user's email address. Null when the account is unavailable or has been deleted.

    - `name: string or null`

      The user's current display name. Null when the account is unavailable, has been deleted, or has no name set.

    - `user_id: string`

      Tagged ID of the user.

  - `BetaSpendLimitScopedAPIKeyActor object`

    A scoped Admin API key acting on behalf of the organization.

    - `type: "scoped_api_key_actor"`

      default: scoped_api_key_actor

    - `scoped_api_key_id: string`
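
Since `name` and `email_address` can both be null, a display label for an actor needs a fallback. One possible approach is sketched here; the function name, the fallback order, and the sample ID are assumptions for illustration.

```python
def actor_label(actor: dict) -> str:
    """Build a display label for either actor variant (hypothetical helper)."""
    kind = actor["type"]
    if kind == "scoped_api_key_actor":
        return f"API key {actor['scoped_api_key_id']}"
    if kind == "user_actor":
        # `deleted` defaults to false when absent.
        if actor.get("deleted", False):
            return f"deleted user {actor['user_id']}"
        # Assumed fallback order: name, then email address, then tagged ID.
        return actor["name"] or actor["email_address"] or actor["user_id"]
    raise ValueError(f"unknown actor type: {kind}")


# Hypothetical unavailable account: null name and email, but not deleted.
unavailable = {
    "type": "user_actor",
    "deleted": False,
    "email_address": None,
    "name": None,
    "user_id": "user_example",
}

print(actor_label(unavailable))  # user_example
```

Checking `deleted` first separates deleted accounts from unavailable ones, which have the same null fields.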

### Beta Spend Limit Increase Request Status

- `BetaSpendLimitIncreaseRequestStatus = "approved" or "denied" or "pending"`

  - `"approved"`

  - `"denied"`

  - `"pending"`
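
These values are what the list endpoint's `status[]` query parameter accepts. A minimal sketch that builds the request path, assuming array parameters are sent by repeating the key once per value; the function name is hypothetical, and the host and authentication headers are left out.

```python
from typing import Iterable, Optional
from urllib.parse import urlencode

LIST_PATH = "/v1/organizations/spend_limit_increase_requests"
STATUSES = {"approved", "denied", "pending"}


def build_list_path(
    statuses: Iterable[str] = (), limit: int = 20, page: Optional[str] = None
) -> str:
    """Build the list path with optional status filters (hypothetical helper)."""
    if not 1 <= limit <= 1000:
        raise ValueError("limit must be between 1 and 1000")
    params = []
    for status in statuses:
        if status not in STATUSES:
            raise ValueError(f"unknown status: {status}")
        # Assumption: array values are encoded as repeated `status[]` keys.
        params.append(("status[]", status))
    params.append(("limit", str(limit)))
    if page is not None:
        # Opaque cursor taken from a previous response's `next_page`.
        params.append(("page", page))
    return f"{LIST_PATH}?{urlencode(params)}"


# The brackets in `status[]` are percent-encoded as %5B%5D.
print(build_list_path(["pending"]))
```

Passing no statuses omits the filter, which returns requests in every status.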

### Increase Request Approve Response

- `IncreaseRequestApproveResponse object`

  - `type: "spend_limit_increase_request"`

    default: spend_limit_increase_request

  - `id: string`

  - `actor: BetaSpendLimitIncreaseRequestActor`

    Who submitted the increase request.

    - `BetaSpendLimitUserActor object`

      A user within the organization. `name` and `email_address` are
      null when the underlying account is unavailable or has been deleted;
      `deleted` is true only for deleted accounts.

      - `type: "user_actor"`

        Actor type. Always `user_actor`.

        default: user_actor

      - `deleted: boolean`

        True only when the underlying account has been deleted.

        default: false

      - `email_address: string or null`

        The user's email address. Null when the account is unavailable or has been deleted.

      - `name: string or null`

        The user's current display name. Null when the account is unavailable, has been deleted, or has no name set.

      - `user_id: string`

        Tagged ID of the user.

    - `BetaSpendLimitScopedAPIKeyActor object`

      A scoped Admin API key acting on behalf of the organization.

      - `type: "scoped_api_key_actor"`

        default: scoped_api_key_actor

      - `scoped_api_key_id: string`

  - `created_at: string`

    format: date-time

  - `period: BetaSpendLimitPeriod`

    - `"daily"`

    - `"monthly"`

    - `"weekly"`

  - `resolution: BetaSpendLimitIncreaseRequestResolution or null`

    How the request was resolved, or `null` while it is pending.

    - `BetaSpendLimitIncreaseRequestDecisionResolution object`

      The request was resolved in some way other than automatic approval: an
      approve or deny call to this API, an admin's action in claude.ai, or an
      action by Anthropic.

      - `type: "decision"`

        Always `decision` for this variant.

        default: decision

    - `BetaSpendLimitIncreaseRequestAutoApprovalResolution object`

      The request was approved automatically under the organization's
      auto-approval setting. The member's per-user limit for the request's
      `period` was raised by a fixed amount for the rest of that period. While
      the raise is in place, that limit's `auto_raise` field says when it
      expires.

      - `type: "auto_approval"`

        Always `auto_approval` for this variant.

        default: auto_approval

      - `amount: string`

        The per-user limit the approval set, as a non-negative integer decimal string in the minor unit of `currency`.

      - `currency: string`

        ISO 4217 code of the currency of `amount` and `increase_amount`.

      - `increase_amount: string`

        The amount the approval added to the limit that blocked the member, as a non-negative integer decimal string in the minor unit of `currency`.

  - `resolved_at: string or null`

    format: date-time

  - `resolved_by: BetaSpendLimitIncreaseRequestResolvedBy or null`

    Who approved or denied the increase request.

    - `BetaSpendLimitUserActor object`

      A user within the organization. `name` and `email_address` are
      null when the underlying account is unavailable or has been deleted;
      `deleted` is true only for deleted accounts.

    - `BetaSpendLimitScopedAPIKeyActor object`

      A scoped Admin API key acting on behalf of the organization.

  - `spend_limit: BetaSpendLimit or null`

    A configured spend limit: a cap on metered spend for one scope and period.

    - `type: "spend_limit"`

      Object type. Always `spend_limit`.

      default: spend_limit

    - `id: string`

      Unique tagged ID of the spend limit (`spl_...`).

    - `amount: string or null`

      Limit amount as a non-negative integer decimal string in the minor unit of `currency` (cents for USD): `"50000"` is $500.00. `null` means no numeric cap is configured at this scope; see the effective report to determine whether a limit applies.

    - `auto_raise: BetaSpendLimitAutoRaise or null`

      Read-only. The automatic raise on this limit, or `null` if it has none. Only a Claude Enterprise member's per-user limit can have one.

      The raise is set when the member's spend-limit increase request is approved automatically, and Anthropic reverts the limit some time after the raise's `expires_at`.

      Setting the limit to a different amount before the revert, through this API or in claude.ai, ends the raise for good: this field becomes `null` and the limit is not reverted, even if a later write sets the raised amount again. Setting the same amount leaves the raise in place, and the limit still reverts. A later period's automatic approval can start a new raise on the same limit.

      - `expires_at: string`

        RFC 3339 datetime at which the raise expires: the start of the limit's next period. The limit keeps the raised amount until Anthropic reverts it some time later, so this value can be in the past.

        format: date-time

      - `reverts_to: BetaSpendLimitAutoRaiseRevertsTo`

        What the revert does: restore the member's earlier per-user amount, or remove this limit so an inherited one applies again.

        - `BetaSpendLimitAutoRaiseRevertsToAmount object`

          The member had a per-user limit before the raise. The revert restores
          this amount.

          - `type: "amount"`

            Always `amount` for this variant.

            default: amount

          - `amount: string`

            The per-user limit the member had before the raise, as a non-negative integer decimal string in the minor unit of the limit's `currency`.

        - `BetaSpendLimitAutoRaiseRevertsToInherited object`

          The member had no per-user limit for this period before the raise. The
          revert removes this limit, and any inherited limit applies again.

          - `type: "inherited"`

            Always `inherited` for this variant.

            default: inherited

      - `spend_limit_increase_request_id: string`

        Tagged ID (`slir_...`) of the spend-limit increase request whose automatic approval set this limit.

    - `created_at: string`

      RFC 3339 datetime at which the spend limit was created.

      format: date-time

    - `currency: string`

      ISO 4217 code of the organization's billing currency; the unit for `amount`.

    - `is_enabled: boolean`

      Read-only. For an `organization` limit, `false` when extra usage is switched off for this organization; `amount` is kept and applies again when extra usage is switched back on. Always `true` for other limits.

    - `period: BetaSpendLimitPeriod`

      Length of the window after which the limit resets. `amount` caps spend within each period.

    - `scope: BetaSpendLimitUserScope or BetaSpendLimitSeatTierScope or BetaSpendLimitRBACGroupScope or 4 more`

      What the limit applies to. A tagged union on `type`; each variant carries the identifier for its scope.

      - `BetaSpendLimitUserScope object`

        Scope selecting a single member of the organization.

        - `type: "user"`

          Scope type. Always `user` for this scope.

          default: user

        - `user_id: string`

          Tagged ID of the member the spend limit applies to.

      - `BetaSpendLimitSeatTierScope object`

        - `type: "seat_tier"`

          default: seat_tier

        - `seat_tier: string`

      - `BetaSpendLimitRBACGroupScope object`

        - `type: "rbac_group"`

          default: rbac_group

        - `rbac_group_id: string`

      - `BetaSpendLimitOrganizationServiceScope object`

        - `type: "organization_service"`

          default: organization_service

        - `service: string`

      - `BetaSpendLimitOrganizationScope object`

        - `type: "organization"`

          default: organization

      - `BetaSpendLimitWorkspaceScope object`

        Scope selecting one workspace of a Claude Console organization.

        - `type: "workspace"`

          Scope type. Always `workspace` for this scope.

          default: workspace

        - `workspace_id: string`

          Tagged ID of the workspace the spend limit applies to.

      - `BetaSpendLimitUsageTierScope object`

        Scope of the monthly spend cap Anthropic sets for a Claude Console
        organization from its usage tier, or a higher cap Anthropic granted the
        organization. Read-only; the limit's `created_at` and `updated_at` are the
        organization's creation time, so `amount` can change while `updated_at`
        stays the same.

        - `type: "usage_tier"`

          Scope type. Always `usage_tier` for this scope.

          default: usage_tier

    - `updated_at: string`

      RFC 3339 datetime at which the spend limit was last modified.

      format: date-time

  - `spend_summary: BetaSpendSummary or null`

    Per-member effective-limit report row (`GET /spend_limits/effective`).

    - `actor: BetaSpendLimitUserActor or BetaSpendLimitScopedAPIKeyActor`

      - `BetaSpendLimitUserActor object`

        A user within the organization. `name` and `email_address` are
        null when the underlying account is unavailable or has been deleted;
        `deleted` is true only for deleted accounts.

      - `BetaSpendLimitScopedAPIKeyActor object`

        A scoped Admin API key acting on behalf of the organization.

    - `amount: string or null`

      Effective limit amount as a non-negative integer decimal string in the minor unit of `currency` (cents for USD). `null` means no limit applies for this row's `period`. Each period resolves independently, so another period may still cap this member.

    - `auto_raise: BetaSpendLimitAutoRaise or null`

      The `auto_raise` of the limit that `spend_limit_id` identifies: `null` unless `source` is the member's own per-user limit (type `user`) and that limit has an automatic raise.

    - `currency: string`

      ISO 4217 code of the organization's billing currency; the unit for `amount` and `period_to_date_spend`.

    - `period: BetaSpendLimitPeriod`

      Period for which this row's effective limit and spend are reported.

    - `period_to_date_spend: string`

      The member's spend so far in the current period, as a non-negative decimal string in the minor unit of `currency` (cents for USD). May carry fractional minor units up to three decimal places (e.g. `"12050.5"`) because metered usage is not rounded to whole cents. Reads as `"0"` when the spend reading is temporarily unavailable.

    - `scope: BetaSpendLimitUserScope or BetaSpendLimitSeatTierScope or BetaSpendLimitRBACGroupScope or 4 more`

      - `BetaSpendLimitUserScope object`

        Scope selecting a single member of the organization.

      - `BetaSpendLimitSeatTierScope object`

      - `BetaSpendLimitRBACGroupScope object`

      - `BetaSpendLimitOrganizationServiceScope object`

      - `BetaSpendLimitOrganizationScope object`

      - `BetaSpendLimitWorkspaceScope object`

        Scope selecting one workspace of a Claude Console organization.

      - `BetaSpendLimitUsageTierScope object`

        Scope of the monthly spend cap Anthropic sets for a Claude Console
        organization from its usage tier, or a higher cap Anthropic granted the
        organization. Read-only; the limit's `created_at` and `updated_at` are the
        organization's creation time, so `amount` can change while `updated_at`
        stays the same.

    - `source: BetaSpendLimitUserScope or BetaSpendLimitSeatTierScope or BetaSpendLimitRBACGroupScope or 4 more`

      - `BetaSpendLimitUserScope object`

        Scope selecting a single member of the organization.

      - `BetaSpendLimitSeatTierScope object`

      - `BetaSpendLimitRBACGroupScope object`

      - `BetaSpendLimitOrganizationServiceScope object`

      - `BetaSpendLimitOrganizationScope object`

      - `BetaSpendLimitWorkspaceScope object`

        Scope selecting one workspace of a Claude Console organization.

      - `BetaSpendLimitUsageTierScope object`

        Scope of the monthly spend cap Anthropic sets for a Claude Console
        organization from its usage tier, or a higher cap Anthropic granted the
        organization. Read-only; the limit's `created_at` and `updated_at` are the
        organization's creation time, so `amount` can change while `updated_at`
        stays the same.

    - `spend_limit_id: string`

  - `status: BetaSpendLimitIncreaseRequestStatus`

    - `"approved"`

    - `"denied"`

    - `"pending"`
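
The `spend_summary`, `auto_raise`, and `scope` fields above can be read as in this minimal sketch, which computes remaining headroom, describes a pending revert, and extracts a scope's identifier. It assumes the response has been parsed from JSON into dictionaries; the helper names, output wording, and sample values are hypothetical.

```python
from datetime import datetime, timezone
from decimal import Decimal
from typing import Optional

# Identifier field per scope type; `organization` and `usage_tier` have none.
SCOPE_ID_FIELD = {
    "user": "user_id",
    "seat_tier": "seat_tier",
    "rbac_group": "rbac_group_id",
    "organization_service": "service",
    "workspace": "workspace_id",
}


def remaining_headroom(summary: dict) -> Optional[Decimal]:
    """Return unspent minor units, or None when no limit applies this period."""
    if summary["amount"] is None:
        return None
    # Spend may be fractional, so both values are parsed as Decimal.
    remaining = Decimal(summary["amount"]) - Decimal(summary["period_to_date_spend"])
    # Assumption: clamp at zero if spend exceeds the limit.
    return max(remaining, Decimal(0))


def describe_auto_raise(auto_raise: Optional[dict], now: datetime) -> str:
    """Describe the raise's state and what its revert will do."""
    if auto_raise is None:
        return "no automatic raise"
    # Replace a trailing "Z" so fromisoformat also works before Python 3.11.
    expires_at = datetime.fromisoformat(
        auto_raise["expires_at"].replace("Z", "+00:00")
    )
    # A past `expires_at` means the raise expired but has not been reverted yet.
    state = "revert pending" if expires_at <= now else "active"
    target = auto_raise["reverts_to"]
    if target["type"] == "amount":
        return f"{state}; reverts to {target['amount']}"
    if target["type"] == "inherited":
        return f"{state}; limit will be removed"
    raise ValueError(f"unknown reverts_to type: {target['type']}")


def scope_identifier(scope: dict) -> Optional[str]:
    """Return the scope's identifier, or None for scopes that carry none."""
    field = SCOPE_ID_FIELD.get(scope["type"])
    return scope[field] if field else None


# Hypothetical, partial `spend_summary` with only the fields used here.
summary = {
    "amount": "60000",
    "period_to_date_spend": "12050.5",
    "scope": {"type": "user", "user_id": "user_example"},
    "auto_raise": {
        "expires_at": "2025-02-01T00:00:00Z",
        "reverts_to": {"type": "amount", "amount": "50000"},
    },
}
now = datetime(2025, 1, 15, tzinfo=timezone.utc)

print(remaining_headroom(summary))  # 47949.5
print(describe_auto_raise(summary["auto_raise"], now))  # active; reverts to 50000
print(scope_identifier(summary["scope"]))  # user_example
```

Because `period_to_date_spend` reads as `"0"` when the spend reading is unavailable, the computed headroom can be overstated and is best treated as an estimate.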