---
title: Installation Settings
url: https://platform.claude.com/docs/en/api/beta/organization/plugins/installation_settings
---

# Installation Settings

## List Plugin Installation Settings

**GET** `/v1/organizations/plugins/{plugin_id}/installation_settings`

List an organization-owned Plugin's installation settings, most recently created
first. These settings determine which members the Plugin is for.

The list holds the Plugin's own organization-wide setting (absent while the Plugin
inherits its marketplace's default) and each RBAC Group's own setting. A
member-owned Plugin has shares instead, so this path returns 404 for one.
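
Because the organization-wide setting is absent while the Plugin inherits its marketplace's default, one filtered request can tell the two cases apart. The following is a minimal sketch: `org_setting_state` and the words it prints are hypothetical names, and it assumes `ANTHROPIC_API_KEY` holds a key with a read scope.

```bash
# Hypothetical helper: prints "own", "inherited", or "not-found" for a Plugin ID.
org_setting_state() {
  local response http_code
  # -w appends the HTTP status on its own line after the body.
  response=$(curl -sS -G -w '\n%{http_code}' \
    "https://api.anthropic.com/v1/organizations/plugins/$1/installation_settings" \
    --data-urlencode 'target_type=organization' \
    -H 'anthropic-version: 2026-10-21' \
    -H "Authorization: Bearer $ANTHROPIC_API_KEY") || return 1
  http_code=$(printf '%s\n' "$response" | tail -n 1)
  case $http_code in
    200)
      # With the filter applied, any returned setting is the organization-wide one.
      case $response in
        *'"installation_preference"'*) echo own ;;
        *) echo inherited ;;
      esac
      ;;
    404) echo not-found ;; # for example, a member-owned Plugin
    *)
      echo "unexpected HTTP $http_code" >&2
      return 1
      ;;
  esac
}
```

For example, `org_setting_state "$PLUGIN_ID"` prints `inherited` when the filtered list comes back empty.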

**Accepted credentials:** an Admin API key with the `read:plugins` or `read:org_audit` scope, or a Compliance Access Key with the `read:compliance_org_data` scope. The `read:compliance_org_data` scope is accepted only while the Compliance API is enabled.

**Rate limit:** 300 requests per minute for the organization the key was created in (the parent organization, if the key has no organization of its own), shared by all Plugins API `GET` and validation requests.

The `anthropic-beta: ce-plugins-2026-09-01` header is accepted but not required. A request without it must send `anthropic-version`. The Plugins API is available to Claude Enterprise organizations only. It is not available to Claude Platform (Claude Console) organizations, or to organizations with HIPAA readiness enabled.

### Path parameters

- `plugin_id: string`

  ID of the Plugin (prefixed `plugin_`).

### Query parameters

- `limit: optional number`

  Number of items to return per page.

  Defaults to `20`. Ranges from `1` to `100`.

  default: 20, minimum: 1, maximum: 100

- `organization_id: optional string`

  A child organization to read instead of the organization the key was created in, given as the organization's UUID or its `org_`-prefixed ID. Only a `read:org_audit` or `read:compliance_org_data` key created for all of a parent organization's linked organizations can name a child of that parent here. Any other key may pass only its own organization's ID; another organization returns a 404. A key with no organization of its own must always pass `organization_id`.

  A value that is neither a UUID nor an `org_`-prefixed ID returns a 400. An organization that is not a child of the key's parent, or where the Plugins API is not available, returns a 404.

- `page: optional string`

  Optionally set to the `next_page` token from the previous response.

  maxLength: 2048

- `target_type: optional "organization" or "rbac_group"`

  Return only settings for this kind of target: `organization` (the organization-wide setting) or `rbac_group` (RBAC Groups' own settings).

  - `"organization"`

  - `"rbac_group"`
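
The query parameters can be combined. As a sketch, the hypothetical `list_group_settings` function below reads only the RBAC Group settings of a child organization at the maximum page size. It assumes `ANTHROPIC_API_KEY` is a key that is allowed to pass that child's `organization_id`.

```bash
# Hypothetical helper: list_group_settings PLUGIN_ID ORGANIZATION_ID
list_group_settings() {
  # -G sends the --data-urlencode pairs as a URL-encoded query string on a GET.
  # --fail makes curl exit non-zero on HTTP statuses of 400 and above.
  curl -sS --fail -G \
    "https://api.anthropic.com/v1/organizations/plugins/$1/installation_settings" \
    --data-urlencode 'target_type=rbac_group' \
    --data-urlencode 'limit=100' \
    --data-urlencode "organization_id=$2" \
    -H 'anthropic-version: 2026-10-21' \
    -H "Authorization: Bearer $ANTHROPIC_API_KEY"
}
```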

### Headers

- `"anthropic-version": optional string`

  The version of the Claude API you want to use.

  Read more about versioning and our version history [here](https://platform.claude.com/docs/en/api/versioning?sdk=http).

- `"anthropic-beta": optional array of AnthropicBeta`

  Optional header to specify the beta version(s) you want to use.

  - `string`

  - `"computer-use-2024-10-22"`

  - `"computer-use-2025-01-24"`

  - `"output-128k-2025-02-19"`

  - `"mcp-client-2025-04-04"`

  - `"mcp-client-2025-11-20"`

  - `"dev-full-thinking-2025-05-14"`

  - `"interleaved-thinking-2025-05-14"`

  - `"code-execution-2025-05-22"`

  - `"context-1m-2025-08-07"`

  - `"context-management-2025-06-27"`

  - `"model-context-window-exceeded-2025-08-26"`

  - `"fast-mode-2026-02-01"`

  - `"output-300k-2026-03-24"`

  - `"user-profiles-2026-03-24"`

  - `"user-profiles-2026-08-18"`

  - `"user-profiles-2026-09-04"`

  - `"advisor-tool-2026-03-01"`

  - `"managed-agents-2026-04-01"`

  - `"dreaming-2026-04-21"`

  - `"thinking-token-count-2026-05-13"`

  - `"server-side-fallback-2026-06-01"`

  - `"server-side-fallback-2026-07-01"`

  - `"fallback-credit-2026-06-01"`

  - `"fallback-credit-2026-07-01"`

  - `"agent-memory-2026-07-22"`

  - `"mid-conversation-tool-changes-2026-07-01"`

  - `"compact-2026-01-12"`

  - `"computer-use-2025-11-24"`

  - `"mcp-tunnels-2026-06-22"`

  - `"structured-outputs-2025-11-13"`

  - `"task-budgets-2026-03-13"`

  - `"thinking-display-updates-2026-08-18"`

  - `"mid-conversation-output-config-2026-07-01"`

  - `"thinking-binding-controls-2026-08-01"`

  - `"mid-conversation-system-clear-at-2026-08-21"`

  - `"compact-2026-09-04"`

  - `"inline-tools-2026-09-15"`

  - `"mcp-client-2026-09-15"`

  - `"ce-plugins-2026-09-01"`

  - `"spend-limit-reads-2026-09-26"`

  - `"telemetry-destinations-2026-08-11"`

  - `"webhooks-2026-10-07"`

  - `"admin-user-sign-out-2026-10-08"`

  - `"message-threads-2026-08-12"`

  - `"analytics-usage-cost-2026-08-24"`

  - `"experimental-claude-tag-2026-10-21"`

  - `"admin-ip-allowlist-2026-10-22"`

  - `"ce-claude-code-managed-settings-2026-10-06"`

  - `"ce-connectors-2026-09-16"`

  - `"ce-project-tags-2026-10-09"`

  - `"efs-2026-10-01"`

  - `"google-managed-data-controls-2026-09-01"`

  - `"mcp-client-2026-11-21"`

  - `"platform-efs-attestation-2026-11-05"`

  - `"resumption-2026-10-08"`

  - `"thinking-display-titles-2026-12-01"`

  - `"user-profiles-billing-2026-10-01"`

### Returns

- `data: array of BetaPluginInstallationSetting`

  - `type: "plugin_installation_setting"`

    Always `plugin_installation_setting`.

    default: plugin_installation_setting

  - `created_at: string`

    When the target was first given a setting for this Plugin.

    format: date-time

  - `installation_preference: BetaPluginInstallationPreference`

    The setting the target holds for this Plugin. One of `required`, `auto_install`, `available`, `not_available`; a value this API does not yet name is returned as stored.

    - `"auto_install"`

    - `"available"`

    - `"not_available"`

    - `"required"`

  - `plugin_id: string`

    The Plugin's ID.

  - `target: BetaPluginInstallationTarget`

    Whose setting this is: `organization` (the Plugin's own organization-wide setting) or `rbac_group` (one RBAC Group's own setting).

    - `BetaPluginTargetOrganization object`

      - `type: "organization"`

        Every member of the organization.

        default: organization

    - `BetaPluginTargetRBACGroup object`

      - `type: "rbac_group"`

        An RBAC Group.

        default: rbac_group

      - `rbac_group_id: string`

        The RBAC Group's ID.

  - `updated_at: string`

    When the target's setting last changed.

    format: date-time

- `next_page: string or null`

  Token to pass as `page` in the next request to retrieve the next page of data.
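
One way to read every setting is to feed `next_page` back as `page` until no token is returned. This is a minimal sketch: `list_all_settings` is a hypothetical name, it assumes `next_page` is `null` on the last page, and it extracts the token with `sed` only to stay dependency-free.

```bash
# Hypothetical helper: prints each page of settings for a Plugin ID.
list_all_settings() {
  local page="" body
  while :; do
    # The page parameter is added only once a token is known.
    body=$(curl -sS --fail -G \
      "https://api.anthropic.com/v1/organizations/plugins/$1/installation_settings" \
      --data-urlencode 'limit=100' \
      ${page:+--data-urlencode "page=$page"} \
      -H 'anthropic-version: 2026-10-21' \
      -H "Authorization: Bearer $ANTHROPIC_API_KEY") || return 1
    printf '%s\n' "$body"
    # Matches only a quoted token, so a null next_page yields an empty string.
    page=$(printf '%s\n' "$body" |
      sed -n 's/.*"next_page"[[:space:]]*:[[:space:]]*"\([^"]*\)".*/\1/p')
    # Assumption: no token means this was the last page.
    [ -n "$page" ] || break
  done
}
```

Using `limit=100` keeps the number of requests counted against the shared read rate limit low. A real JSON parser is the safer choice in production code.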

### Example

```bash
# List the first page of installation settings for the Plugin in $PLUGIN_ID.
curl "https://api.anthropic.com/v1/organizations/plugins/$PLUGIN_ID/installation_settings" \
    -H 'anthropic-version: 2026-10-21' \
    -H "Authorization: Bearer $ANTHROPIC_API_KEY"
```

#### Response (200)

```json
{
  "data": [
    {
      "created_at": "2026-03-14T09:26:53.589793Z",
      "installation_preference": "auto_install",
      "plugin_id": "plugin_01JyHfbRkZvD1gW7oTqXc3Ne",
      "target": {
        "type": "organization"
      },
      "type": "plugin_installation_setting",
      "updated_at": "2026-03-14T09:26:53.589793Z"
    }
  ],
  "next_page": "page_MjAyNi0wOS0xNlQxNDowNTowOVo"
}
```

## Set Plugin Installation Setting

**POST** `/v1/organizations/plugins/{plugin_id}/installation_settings/{target}`

Set or change an organization-owned Plugin's installation setting for the whole
organization or for one RBAC Group.

Writing the value a target already holds as its own setting changes nothing.

A member-owned Plugin has shares instead of installation settings, so this path
returns 404 for one.

Send a Plugin's installation-setting writes one at a time. If several writes for the
same Plugin arrive at the same time, the server handles them one after another and
can answer some of them with `503` instead of applying them. That `503` carries
`x-should-retry: true`, and the write is safe to repeat: wait a second or two, then
send it again.
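
The retry rule can be sketched as a small loop that repeats the write only on a `503` carrying `x-should-retry: true`. The name `set_with_retry` is hypothetical, and the cap of five attempts is an assumption, not a documented limit.

```bash
# Hypothetical helper: set_with_retry PLUGIN_ID TARGET PREFERENCE
set_with_retry() {
  local attempt=1 max_attempts=5 response http_code # the cap is an assumption
  while [ "$attempt" -le "$max_attempts" ]; do
    # -D - prints the response headers; -w appends the status as the last line.
    response=$(curl -sS -o /dev/null -D - -w '%{http_code}' \
      "https://api.anthropic.com/v1/organizations/plugins/$1/installation_settings/$2" \
      -H 'Content-Type: application/json' \
      -H 'anthropic-version: 2026-10-21' \
      -H "Authorization: Bearer $ANTHROPIC_API_KEY" \
      -d "{\"installation_preference\": \"$3\"}") || return 1
    http_code=$(printf '%s\n' "$response" | tail -n 1)
    if [ "$http_code" = 200 ]; then
      return 0
    fi
    # Anything other than a 503 marked as retryable is reported as a failure.
    if [ "$http_code" != 503 ] ||
      ! printf '%s\n' "$response" | grep -qi '^x-should-retry: *true'; then
      echo "write failed with HTTP $http_code" >&2
      return 1
    fi
    sleep 2
    attempt=$((attempt + 1))
  done
  echo "gave up after $max_attempts attempts" >&2
  return 1
}
```

For example, `set_with_retry "$PLUGIN_ID" organization required` exits with status 0 once the write is applied.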

**Accepted credentials:** an Admin API key with the `write:plugins` scope.

**Rate limit:** 60 requests per minute per organization, shared by all Plugins API requests that create, change, or delete something.
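
A limit of 60 requests per minute averages to one write per second. The sketch below applies one value to several RBAC Groups sequentially with a one-second pause between writes. `set_for_groups` is a hypothetical name, and the pacing assumes no other client is using the organization's write budget.

```bash
# Hypothetical helper: set_for_groups PLUGIN_ID PREFERENCE GROUP_ID...
set_for_groups() {
  local plugin_id="$1" preference="$2" group_id
  shift 2
  for group_id in "$@"; do
    # Writes for the same Plugin go out one at a time; stop at the first failure.
    curl -sS --fail -o /dev/null \
      "https://api.anthropic.com/v1/organizations/plugins/$plugin_id/installation_settings/$group_id" \
      -H 'Content-Type: application/json' \
      -H 'anthropic-version: 2026-10-21' \
      -H "Authorization: Bearer $ANTHROPIC_API_KEY" \
      -d "{\"installation_preference\": \"$preference\"}" || return 1
    echo "set $group_id"
    # Assumption: this script is the only writer, so 1 s per write stays within 60/min.
    sleep 1
  done
}
```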

The `anthropic-beta: ce-plugins-2026-09-01` header is accepted but not required. A request without it must send `anthropic-version`. The Plugins API is available to Claude Enterprise organizations only. It is not available to Claude Platform (Claude Console) organizations, or to organizations with HIPAA readiness enabled.

### Path parameters

- `plugin_id: string`

  ID of the Plugin (prefixed `plugin_`).

- `target: string`

  The target whose setting is written: the literal `organization` for the Plugin's organization-wide setting, or an RBAC Group's ID (prefixed `rbac_group_`) for that group's own setting. Writing the `organization` target stops the Plugin from inheriting its marketplace's default, even when the value written equals that default.
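
Since both path parameters have a fixed shape, a client can check them before sending a write. The hypothetical `setting_url` function below is a sketch that tests only the documented prefixes; it cannot tell whether an ID exists.

```bash
# Hypothetical helper: setting_url PLUGIN_ID TARGET prints the request URL.
setting_url() {
  case $1 in
    plugin_?*) ;;
    *)
      echo "not a Plugin ID: $1" >&2
      return 1
      ;;
  esac
  # The target is the literal "organization" or an rbac_group_-prefixed ID.
  case $2 in
    organization | rbac_group_?*) ;;
    *)
      echo "not a valid target: $2" >&2
      return 1
      ;;
  esac
  printf 'https://api.anthropic.com/v1/organizations/plugins/%s/installation_settings/%s\n' "$1" "$2"
}
```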

### Headers

- `"anthropic-version": optional string`

  The version of the Claude API you want to use.

  Read more about versioning and our version history [here](https://platform.claude.com/docs/en/api/versioning?sdk=http).

- `"anthropic-beta": optional array of AnthropicBeta`

  Optional header to specify the beta version(s) you want to use.

  - `string`

  - `"computer-use-2024-10-22"`

  - `"computer-use-2025-01-24"`

  - `"output-128k-2025-02-19"`

  - `"mcp-client-2025-04-04"`

  - `"mcp-client-2025-11-20"`

  - `"dev-full-thinking-2025-05-14"`

  - `"interleaved-thinking-2025-05-14"`

  - `"code-execution-2025-05-22"`

  - `"context-1m-2025-08-07"`

  - `"context-management-2025-06-27"`

  - `"model-context-window-exceeded-2025-08-26"`

  - `"fast-mode-2026-02-01"`

  - `"output-300k-2026-03-24"`

  - `"user-profiles-2026-03-24"`

  - `"user-profiles-2026-08-18"`

  - `"user-profiles-2026-09-04"`

  - `"advisor-tool-2026-03-01"`

  - `"managed-agents-2026-04-01"`

  - `"dreaming-2026-04-21"`

  - `"thinking-token-count-2026-05-13"`

  - `"server-side-fallback-2026-06-01"`

  - `"server-side-fallback-2026-07-01"`

  - `"fallback-credit-2026-06-01"`

  - `"fallback-credit-2026-07-01"`

  - `"agent-memory-2026-07-22"`

  - `"mid-conversation-tool-changes-2026-07-01"`

  - `"compact-2026-01-12"`

  - `"computer-use-2025-11-24"`

  - `"mcp-tunnels-2026-06-22"`

  - `"structured-outputs-2025-11-13"`

  - `"task-budgets-2026-03-13"`

  - `"thinking-display-updates-2026-08-18"`

  - `"mid-conversation-output-config-2026-07-01"`

  - `"thinking-binding-controls-2026-08-01"`

  - `"mid-conversation-system-clear-at-2026-08-21"`

  - `"compact-2026-09-04"`

  - `"inline-tools-2026-09-15"`

  - `"mcp-client-2026-09-15"`

  - `"ce-plugins-2026-09-01"`

  - `"spend-limit-reads-2026-09-26"`

  - `"telemetry-destinations-2026-08-11"`

  - `"webhooks-2026-10-07"`

  - `"admin-user-sign-out-2026-10-08"`

  - `"message-threads-2026-08-12"`

  - `"analytics-usage-cost-2026-08-24"`

  - `"experimental-claude-tag-2026-10-21"`

  - `"admin-ip-allowlist-2026-10-22"`

  - `"ce-claude-code-managed-settings-2026-10-06"`

  - `"ce-connectors-2026-09-16"`

  - `"ce-project-tags-2026-10-09"`

  - `"efs-2026-10-01"`

  - `"google-managed-data-controls-2026-09-01"`

  - `"mcp-client-2026-11-21"`

  - `"platform-efs-attestation-2026-11-05"`

  - `"resumption-2026-10-08"`

  - `"thinking-display-titles-2026-12-01"`

  - `"user-profiles-billing-2026-10-01"`

### Body parameters

- `installation_preference: BetaPluginInstallationPreference`

  The installation setting to give the target for this Plugin: one of `required`, `auto_install`, `available`, `not_available`.

  - `"auto_install"`

  - `"available"`

  - `"not_available"`

  - `"required"`
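
The body has a single field, so building it locally is a convenient place to catch a typo before it uses up a request. This is a minimal sketch; `preference_body` is a hypothetical name, and it accepts only the four values listed above.

```bash
# Hypothetical helper: prints the JSON body for one of the four named values.
preference_body() {
  case $1 in
    required | auto_install | available | not_available)
      printf '{"installation_preference": "%s"}\n' "$1"
      ;;
    *)
      echo "unknown installation preference: $1" >&2
      return 1
      ;;
  esac
}
```

Build the body first and send it only on success, for example with `body=$(preference_body required)` followed by `-d "$body"` on the `curl` call.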

### Returns

- `BetaPluginInstallationSetting object`

  The installation setting an organization-owned Plugin holds for one
  target. It has no ID of its own: it is addressed by the Plugin's ID and the
  target.

  - `type: "plugin_installation_setting"`

    Always `plugin_installation_setting`.

    default: plugin_installation_setting

  - `created_at: string`

    When the target was first given a setting for this Plugin.

    format: date-time

  - `installation_preference: BetaPluginInstallationPreference`

    The setting the target holds for this Plugin. One of `required`, `auto_install`, `available`, `not_available`; a value this API does not yet name is returned as stored.

    - `"auto_install"`

    - `"available"`

    - `"not_available"`

    - `"required"`

  - `plugin_id: string`

    The Plugin's ID.

  - `target: BetaPluginInstallationTarget`

    Whose setting this is: `organization` (the Plugin's own organization-wide setting) or `rbac_group` (one RBAC Group's own setting).

    - `BetaPluginTargetOrganization object`

      - `type: "organization"`

        Every member of the organization.

        default: organization

    - `BetaPluginTargetRBACGroup object`

      - `type: "rbac_group"`

        An RBAC Group.

        default: rbac_group

      - `rbac_group_id: string`

        The RBAC Group's ID.

  - `updated_at: string`

    When the target's setting last changed.

    format: date-time

### Errors

Any method can also return the general [HTTP errors](https://platform.claude.com/docs/en/api/errors?sdk=http).

Each code below is the value of `error.details.error_code` in the response body.

- `sandbox_egress_restricted` (HTTP status 403)

  The request came from a Claude sandbox with restricted network access, and such a sandbox is not allowed to make this request. Send it from outside the sandbox, or from a sandbox with unrestricted network access.
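
A client can use the error code to tell this 403 apart from other 403 responses. The sketch below uses the hypothetical name `is_sandbox_block` and assumes `error_code` appears only once in the body, at `error.details.error_code`.

```bash
# Hypothetical helper: is_sandbox_block HTTP_STATUS RESPONSE_BODY
# Succeeds only for a 403 whose error code is sandbox_egress_restricted.
is_sandbox_block() {
  local code
  [ "$1" = 403 ] || return 1
  # Assumption: the only "error_code" key is the one under error.details.
  code=$(printf '%s\n' "$2" |
    sed -n 's/.*"error_code"[[:space:]]*:[[:space:]]*"\([^"]*\)".*/\1/p')
  [ "$code" = sandbox_egress_restricted ]
}
```

When the check succeeds, repeating the request from the same sandbox should not be expected to help; it has to be sent from a different environment.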

### Example

```bash
# $TARGET is "organization" or an RBAC Group ID; -d makes curl send a POST.
curl "https://api.anthropic.com/v1/organizations/plugins/$PLUGIN_ID/installation_settings/$TARGET" \
    -H 'Content-Type: application/json' \
    -H 'anthropic-version: 2026-10-21' \
    -H "Authorization: Bearer $ANTHROPIC_API_KEY" \
    -d '{
          "installation_preference": "required"
        }'
```

#### Response (200)

```json
{
  "created_at": "2026-03-14T09:26:53.589793Z",
  "installation_preference": "auto_install",
  "plugin_id": "plugin_01JyHfbRkZvD1gW7oTqXc3Ne",
  "target": {
    "type": "organization"
  },
  "type": "plugin_installation_setting",
  "updated_at": "2026-03-14T09:26:53.589793Z"
}
```

## Remove Plugin Installation Setting

**DELETE** `/v1/organizations/plugins/{plugin_id}/installation_settings/{target}`

Remove an organization-owned Plugin's own installation setting for the whole
organization or for one RBAC Group.

Removing the `organization` target returns the Plugin to its marketplace's default
installation setting and leaves the groups' settings in place. Removing a group's
setting makes the group's members fall back to the Plugin's organization-wide setting
or to the settings of their other groups.

This path returns 404 for a member-owned Plugin and for a target that holds no setting
of its own. A Plugin that already inherits its marketplace's default holds no
`organization` setting.

A removal counts as one of the Plugin's installation-setting writes: send all of those
writes one at a time. If several arrive for the same Plugin at the same time, the server
handles them one after another and can answer some of them with `503` and
`x-should-retry: true` instead of applying them; wait a second or two and send the
removal again. A `404` on the repeat means the setting is already gone.
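
A removal loop therefore treats `404` differently on the first attempt and on a repeat. This is a minimal sketch: `remove_with_retry` is a hypothetical name, and the cap of five attempts is an assumption.

```bash
# Hypothetical helper: remove_with_retry PLUGIN_ID TARGET
remove_with_retry() {
  local attempt=1 max_attempts=5 response http_code # the cap is an assumption
  while [ "$attempt" -le "$max_attempts" ]; do
    # -D - prints the response headers; -w appends the status as the last line.
    response=$(curl -sS -X DELETE -o /dev/null -D - -w '%{http_code}' \
      "https://api.anthropic.com/v1/organizations/plugins/$1/installation_settings/$2" \
      -H 'anthropic-version: 2026-10-21' \
      -H "Authorization: Bearer $ANTHROPIC_API_KEY") || return 1
    http_code=$(printf '%s\n' "$response" | tail -n 1)
    if [ "$http_code" = 200 ]; then
      return 0
    fi
    # A 404 on a repeat means the setting is already gone.
    if [ "$http_code" = 404 ] && [ "$attempt" -gt 1 ]; then
      return 0
    fi
    # Everything else, including a first-attempt 404, fails unless marked retryable.
    if [ "$http_code" != 503 ] ||
      ! printf '%s\n' "$response" | grep -qi '^x-should-retry: *true'; then
      echo "removal failed with HTTP $http_code" >&2
      return 1
    fi
    sleep 2
    attempt=$((attempt + 1))
  done
  echo "gave up after $max_attempts attempts" >&2
  return 1
}
```

A `404` on the first attempt is reported as a failure because it can also mean the Plugin is member-owned.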

**Accepted credentials:** an Admin API key with the `write:plugins` scope.

**Rate limit:** 60 requests per minute per organization, shared by all Plugins API requests that create, change, or delete something.

The `anthropic-beta: ce-plugins-2026-09-01` header is accepted but not required. A request without it must send `anthropic-version`. The Plugins API is available to Claude Enterprise organizations only. It is not available to Claude Platform (Claude Console) organizations, or to organizations with HIPAA readiness enabled.

### Path parameters

- `plugin_id: string`

  ID of the Plugin (prefixed `plugin_`).

- `target: string`

  The target whose own setting is removed: the literal `organization` for the Plugin's organization-wide setting, or an RBAC Group's ID (prefixed `rbac_group_`) for that group's own setting. Removing the `organization` setting returns the Plugin to its marketplace's default.

### Headers

- `"anthropic-version": optional string`

  The version of the Claude API you want to use.

  Read more about versioning and our version history [here](https://platform.claude.com/docs/en/api/versioning?sdk=http).

- `"anthropic-beta": optional array of AnthropicBeta`

  Optional header to specify the beta version(s) you want to use.

  - `string`

  - `"computer-use-2024-10-22"`

  - `"computer-use-2025-01-24"`

  - `"output-128k-2025-02-19"`

  - `"mcp-client-2025-04-04"`

  - `"mcp-client-2025-11-20"`

  - `"dev-full-thinking-2025-05-14"`

  - `"interleaved-thinking-2025-05-14"`

  - `"code-execution-2025-05-22"`

  - `"context-1m-2025-08-07"`

  - `"context-management-2025-06-27"`

  - `"model-context-window-exceeded-2025-08-26"`

  - `"fast-mode-2026-02-01"`

  - `"output-300k-2026-03-24"`

  - `"user-profiles-2026-03-24"`

  - `"user-profiles-2026-08-18"`

  - `"user-profiles-2026-09-04"`

  - `"advisor-tool-2026-03-01"`

  - `"managed-agents-2026-04-01"`

  - `"dreaming-2026-04-21"`

  - `"thinking-token-count-2026-05-13"`

  - `"server-side-fallback-2026-06-01"`

  - `"server-side-fallback-2026-07-01"`

  - `"fallback-credit-2026-06-01"`

  - `"fallback-credit-2026-07-01"`

  - `"agent-memory-2026-07-22"`

  - `"mid-conversation-tool-changes-2026-07-01"`

  - `"compact-2026-01-12"`

  - `"computer-use-2025-11-24"`

  - `"mcp-tunnels-2026-06-22"`

  - `"structured-outputs-2025-11-13"`

  - `"task-budgets-2026-03-13"`

  - `"thinking-display-updates-2026-08-18"`

  - `"mid-conversation-output-config-2026-07-01"`

  - `"thinking-binding-controls-2026-08-01"`

  - `"mid-conversation-system-clear-at-2026-08-21"`

  - `"compact-2026-09-04"`

  - `"inline-tools-2026-09-15"`

  - `"mcp-client-2026-09-15"`

  - `"ce-plugins-2026-09-01"`

  - `"spend-limit-reads-2026-09-26"`

  - `"telemetry-destinations-2026-08-11"`

  - `"webhooks-2026-10-07"`

  - `"admin-user-sign-out-2026-10-08"`

  - `"message-threads-2026-08-12"`

  - `"analytics-usage-cost-2026-08-24"`

  - `"experimental-claude-tag-2026-10-21"`

  - `"admin-ip-allowlist-2026-10-22"`

  - `"ce-claude-code-managed-settings-2026-10-06"`

  - `"ce-connectors-2026-09-16"`

  - `"ce-project-tags-2026-10-09"`

  - `"efs-2026-10-01"`

  - `"google-managed-data-controls-2026-09-01"`

  - `"mcp-client-2026-11-21"`

  - `"platform-efs-attestation-2026-11-05"`

  - `"resumption-2026-10-08"`

  - `"thinking-display-titles-2026-12-01"`

  - `"user-profiles-billing-2026-10-01"`

### Returns

- `BetaDeletedPluginInstallationSetting object`

  Confirmation that one target's installation setting was removed, naming
  the Plugin and the target in place of an ID.

  - `type: "plugin_installation_setting_deleted"`

    Always `plugin_installation_setting_deleted`.

    default: plugin_installation_setting_deleted

  - `plugin_id: string`

    The Plugin's ID.

  - `target: BetaPluginInstallationTarget`

    Whose setting was removed.

    - `BetaPluginTargetOrganization object`

      - `type: "organization"`

        Every member of the organization.

        default: organization

    - `BetaPluginTargetRBACGroup object`

      - `type: "rbac_group"`

        An RBAC Group.

        default: rbac_group

      - `rbac_group_id: string`

        The RBAC Group's ID.

### Errors

Any method can also return the general [HTTP errors](https://platform.claude.com/docs/en/api/errors?sdk=http).

Each code below is the value of `error.details.error_code` in the response body.

- `sandbox_egress_restricted` (HTTP status 403)

  The request came from a Claude sandbox with restricted network access, and such a sandbox is not allowed to make this request. Send it from outside the sandbox, or from a sandbox with unrestricted network access.

### Example

```bash
# $TARGET is "organization" or an RBAC Group ID.
curl "https://api.anthropic.com/v1/organizations/plugins/$PLUGIN_ID/installation_settings/$TARGET" \
    -X DELETE \
    -H 'anthropic-version: 2026-10-21' \
    -H "Authorization: Bearer $ANTHROPIC_API_KEY"
```

#### Response (200)

```json
{
  "plugin_id": "plugin_01JyHfbRkZvD1gW7oTqXc3Ne",
  "target": {
    "type": "organization"
  },
  "type": "plugin_installation_setting_deleted"
}
```

## Domain types

### Beta Deleted Plugin Installation Setting

- `BetaDeletedPluginInstallationSetting object`

  Confirmation that one target's installation setting was removed, naming
  the Plugin and the target in place of an ID.

  - `type: "plugin_installation_setting_deleted"`

    Always `plugin_installation_setting_deleted`.

    default: plugin_installation_setting_deleted

  - `plugin_id: string`

    The Plugin's ID.

  - `target: BetaPluginInstallationTarget`

    Whose setting was removed.

    - `BetaPluginTargetOrganization object`

      - `type: "organization"`

        Every member of the organization.

        default: organization

    - `BetaPluginTargetRBACGroup object`

      - `type: "rbac_group"`

        An RBAC Group.

        default: rbac_group

      - `rbac_group_id: string`

        The RBAC Group's ID.

### Beta Plugin Installation Setting

- `BetaPluginInstallationSetting object`

  The installation setting an organization-owned Plugin holds for one
  target. It has no ID of its own: it is addressed by the Plugin's ID and the
  target.

  - `type: "plugin_installation_setting"`

    Always `plugin_installation_setting`.

    default: plugin_installation_setting

  - `created_at: string`

    When the target was first given a setting for this Plugin.

    format: date-time

  - `installation_preference: BetaPluginInstallationPreference`

    The setting the target holds for this Plugin. One of `required`, `auto_install`, `available`, `not_available`; a value this API does not yet name is returned as stored.

    - `"auto_install"`

    - `"available"`

    - `"not_available"`

    - `"required"`

  - `plugin_id: string`

    The Plugin's ID.

  - `target: BetaPluginInstallationTarget`

    Whose setting this is: `organization` (the Plugin's own organization-wide setting) or `rbac_group` (one RBAC Group's own setting).

    - `BetaPluginTargetOrganization object`

      - `type: "organization"`

        Every member of the organization.

        default: organization

    - `BetaPluginTargetRBACGroup object`

      - `type: "rbac_group"`

        An RBAC Group.

        default: rbac_group

      - `rbac_group_id: string`

        The RBAC Group's ID.

  - `updated_at: string`

    When the target's setting last changed.

    format: date-time
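
Responses describe the target as an object, while the set and remove paths take it as a single string. A minimal sketch of the conversion follows; `target_segment` is a hypothetical name, it expects the JSON of exactly one setting, and it assumes `rbac_group_id` is the same `rbac_group_`-prefixed ID the path expects.

```bash
# Hypothetical helper: prints the {target} path segment for one setting object.
target_segment() {
  local group_id
  # Assumption: rbac_group_id can be used directly as the path segment.
  group_id=$(printf '%s\n' "$1" |
    sed -n 's/.*"rbac_group_id"[[:space:]]*:[[:space:]]*"\([^"]*\)".*/\1/p')
  # An organization target has no rbac_group_id, so use the literal instead.
  printf '%s\n' "${group_id:-organization}"
}
```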