---
title: Invites
url: https://platform.claude.com/docs/en/api/beta/organization/invites
---

# Invites

## Create Invite

**POST** `/v1/organizations/invites`

Invite a user to join the organization by email.

On plans that draw members from a finite pool of purchased seats, the invite automatically consumes a seat from the lowest tier with availability; there is no seat-tier parameter. When no seat is free, the request fails with a 400 error instead of purchasing a seat.

### Headers

- `"anthropic-version": optional string`

  The version of the Claude API you want to use.

  Read more about [versioning and our version history](https://platform.claude.com/docs/en/api/versioning?sdk=http).

### Body parameters

- `email: string`

  Email address of the User to invite.

  format: email

- `role: "billing" or "claude_code_user" or "developer" or 2 more`

  Role for the invited User.

  The accepted values depend on the organization type. Console and API organizations accept `user`, `developer`, `billing`, and `claude_code_user`; `admin` cannot be assigned through the API. Claude Enterprise organizations accept `user` and `managed`; inviting with the `managed` role requires the `write:rbac_groups` scope in addition to `write:members`.

  - `"billing"`

  - `"claude_code_user"`

  - `"developer"`

  - `"managed"`

  - `"user"`

- `rbac_group_ids: optional array of string`

  RBAC group IDs to assign to the User when the Invite is accepted. A non-empty array is accepted only for a Claude Enterprise organization with RBAC groups, and requires the key to carry the `write:rbac_groups` scope.

  maxItems: 100
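
The role and scope rules above can be checked on the client before a request is sent. This is a minimal sketch: the helper names and the `console` and `enterprise` labels are hypothetical, and treating `write:members` as the baseline scope for every Enterprise invite is an assumption drawn from the `managed` role description.

```bash
# Hypothetical helper: return 0 only if the role is accepted for the organization type.
# "console" (Console and API organizations) and "enterprise" are local labels, not API values.
invite_role_allowed() {
  case "$1:$2" in
    console:user | console:developer | console:billing | console:claude_code_user) return 0 ;;
    enterprise:user | enterprise:managed) return 0 ;;
    *) return 1 ;; # includes "admin", which cannot be assigned through the API
  esac
}

# Hypothetical helper: print the scopes an Enterprise invite needs, given a role
# and the number of RBAC group IDs in the request.
# Assumption: write:members is always required.
invite_scopes_needed() {
  role=$1
  group_count=${2:-0}
  if [ "$role" = "managed" ] || [ "$group_count" -gt 0 ]; then
    echo "write:members write:rbac_groups"
  else
    echo "write:members"
  fi
}
```

For example, `invite_role_allowed console admin` fails, and `invite_scopes_needed user 2` includes `write:rbac_groups` because the group list is non-empty. The server remains the authority on what it accepts.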

### Returns

- `BetaOrganizationInvite object`

  - `type: "invite"`

    Object type.

    For Invites, this is always `"invite"`.

    default: invite

  - `id: string`

    ID of the Invite.

  - `accepted_at: string or null`

    RFC 3339 datetime string indicating when the Invite was accepted, or null if it has not been accepted.

    format: date-time

  - `created_by: BetaOrganizationInviteActor or null`

    Who sent the Invite: a User, a service account, an Admin API key, an API key, or Anthropic. Null if the sender isn't recorded.

    - `BetaOrganizationInviteUserActor object`

      - `type: "user_actor"`

        Actor type. Always `"user_actor"` for a User.

        default: user_actor

      - `user_id: string`

        ID of the User who sent the Invite.

    - `BetaOrganizationInviteServiceAccountActor object`

      - `type: "service_account_actor"`

        Actor type. Always `"service_account_actor"` for a service account.

        default: service_account_actor

      - `service_account_id: string`

        ID of the service account that sent the Invite.

    - `BetaOrganizationInviteAdminAPIKeyActor object`

      - `type: "admin_api_key_actor"`

        Actor type. Always `"admin_api_key_actor"` for an Admin API key.

        default: admin_api_key_actor

      - `admin_api_key_id: string`

        ID of the Admin API key that sent the Invite.

    - `BetaOrganizationInviteAPIActor object`

      - `type: "api_actor"`

        Actor type. Always `"api_actor"` for an API key.

        default: api_actor

      - `api_key_id: string`

        ID of the API key that sent the Invite.

    - `BetaOrganizationInviteAnthropicActor object`

      - `type: "anthropic_actor"`

        Actor type. Always `"anthropic_actor"` for Anthropic staff.

        default: anthropic_actor

      - `email_address: unknown or null`

        Always null. Anthropic staff aren't named.

  - `email: string`

    Email of the User being invited.

  - `expires_at: string`

    RFC 3339 datetime string indicating when the Invite expires.

    format: date-time

  - `invited_at: string`

    RFC 3339 datetime string indicating when the Invite was created.

    format: date-time

  - `rbac_group_ids: array of string`

    RBAC group IDs recorded on the Invite (Claude Enterprise organizations), to be assigned to the User when the Invite is accepted. `[]` when none.

  - `role: BetaOrganizationRole`

    Organization role of the User.

    - `"admin"`

    - `"billing"`

    - `"claude_code_user"`

    - `"developer"`

    - `"managed"`

    - `"membership_admin"`

    - `"owner"`

    - `"primary_owner"`

    - `"user"`

  - `status: "accepted" or "deleted" or "expired" or "pending"`

    Status of the Invite.

    - `"accepted"`

    - `"deleted"`

    - `"expired"`

    - `"pending"`

### Errors

Any method can also return the general [HTTP errors](https://platform.claude.com/docs/en/api/errors?sdk=http).

Each code below is the value of `error.details.error_code` in the response body.

- `already_member` (HTTP status 400)

  The email address already belongs to a user in the organization. The message names the user.

- `cannot_invite_emails_with_unverified_domains` (HTTP status 400)

  The email address's domain is not one of the verified domains of the organization's parent organization.

- `email_domain_not_allowed` (HTTP status 400)

  The organization restricts invites to an allowed list of email domains, and the list is empty or does not include the email address's domain.

- `invite_already_exists` (HTTP status 400)

  A pending invite already exists for the email address. The message names the invite.

- `org_member_limit_exceeded` (HTTP status 400)

  The organization has reached the member limit that Anthropic set for it. Pending invites count toward the limit.

- `rbac_group_grants_owner_access` (HTTP status 400)

  A role attached to an RBAC group in the request grants owner access. This API does not add members to such a group (directly or through an invite), remove its members, or delete it. Make the change in the organization's admin settings in Claude.

- `rbac_group_owner_access_unconfirmed` (HTTP status 400)

  The API could not finish checking whether an RBAC group in the request grants owner access, so it made no change. Retrying the same request will not help. Make the change in the organization's admin settings in Claude.

- `sandbox_egress_restricted` (HTTP status 403)

  The request came from a Claude sandbox with restricted network access, and such sandboxes cannot make this request. Send it from outside the sandbox, or from a sandbox with unrestricted network access.
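
A script that invites many users can branch on `error.details.error_code` instead of the shared 400 status. The sketch below groups the codes by the follow-up they suggest; the helper names and action labels are hypothetical, and the `sed` extraction assumes `error_code` appears once in the body (a JSON parser is safer in production).

```bash
# Hypothetical helper: read a response body on stdin and print its error_code.
# Assumption: the key "error_code" occurs once in the body.
extract_error_code() {
  tr -d '\n' | sed -n 's/.*"error_code"[[:space:]]*:[[:space:]]*"\([^"]*\)".*/\1/p'
}

# Hypothetical helper: map an error code to a local action label.
invite_error_action() {
  case "$1" in
    already_member | invite_already_exists)
      echo "skip" ;;               # the user is already a member or already invited
    cannot_invite_emails_with_unverified_domains | email_domain_not_allowed)
      echo "check-domain" ;;       # the email's domain is not permitted
    org_member_limit_exceeded)
      echo "free-capacity" ;;      # pending invites count toward the limit
    rbac_group_grants_owner_access | rbac_group_owner_access_unconfirmed)
      echo "use-admin-settings" ;; # make the change in Claude's admin settings
    sandbox_egress_restricted)
      echo "change-network" ;;     # send from outside the restricted sandbox
    *)
      echo "unhandled" ;;          # fall back to general HTTP error handling
  esac
}
```

With a saved error body in a hypothetical file `response.json`, `invite_error_action "$(extract_error_code < response.json)"` prints the action label.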

### Example

```bash
curl https://api.anthropic.com/v1/organizations/invites \
    -H 'Content-Type: application/json' \
    -H 'anthropic-version: 2026-10-21' \
    -H "Authorization: Bearer $ANTHROPIC_API_KEY" \
    -d '{
          "email": "user@example.com",
          "role": "user"
        }'
```

#### Response (200)

```json
{
  "id": "invite_015gWxCN9Hfg2QhZwTK7Mdeu",
  "accepted_at": "2019-12-27T18:11:19.117Z",
  "created_by": {
    "type": "user_actor",
    "user_id": "user_01WxYzAbCdEfGhJkMnPqRsTu"
  },
  "email": "user@example.com",
  "expires_at": "2024-11-20T23:58:27.427722Z",
  "invited_at": "2024-10-30T23:58:27.427722Z",
  "rbac_group_ids": [
    "string"
  ],
  "role": "admin",
  "status": "pending",
  "type": "invite"
}
```
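
For a Claude Enterprise organization with RBAC groups, the same request can also carry `rbac_group_ids`. This is a minimal sketch with a hypothetical helper name; it assumes the key carries the `write:rbac_groups` scope and that the arguments contain no characters that need JSON escaping.

```bash
# Hypothetical helper. Usage: create_enterprise_invite EMAIL ROLE [GROUP_ID...]
# Assumption: arguments need no JSON escaping (no quotes or backslashes).
create_enterprise_invite() {
  email=$1
  role=$2
  shift 2

  # Join the remaining arguments into a comma-separated list of JSON strings.
  groups=""
  for group_id in "$@"; do
    groups="${groups:+$groups, }\"$group_id\""
  done

  curl -sS https://api.anthropic.com/v1/organizations/invites \
      -H 'Content-Type: application/json' \
      -H 'anthropic-version: 2026-10-21' \
      -H "Authorization: Bearer $ANTHROPIC_API_KEY" \
      -d "{\"email\": \"$email\", \"role\": \"$role\", \"rbac_group_ids\": [$groups]}"
}
```

For example, `create_enterprise_invite user@example.com managed "$GROUP_ID"`, where `GROUP_ID` is a placeholder for a real RBAC group ID. The groups are recorded on the Invite and assigned when the User accepts it.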

## List Invites

**GET** `/v1/organizations/invites`

List the organization's invites.

### Query parameters

- `after_id: optional string`

  ID of the object to use as a cursor for pagination. When provided, returns the page of results immediately after this object.

- `before_id: optional string`

  ID of the object to use as a cursor for pagination. When provided, returns the page of results immediately before this object.

- `email: optional string`

  Filter by the email address the Invite was sent to. Matching follows the same rules as the Users list's `email` filter (normalized, case-insensitive).

  format: email

- `limit: optional number`

  Number of items to return per page.

  Defaults to `20`. Ranges from `1` to `1000`.

  default: 20, minimum: 1, maximum: 1000

- `"roles[]": optional array of string`

  Filter to Invites whose `role` equals any of the supplied values. Repeat the parameter to supply more than one value.

  Accepted values depend on the organization type: Console and API organizations accept `user`, `developer`, `billing`, `admin`, and `claude_code_user`; Claude Enterprise organizations accept `user`, `owner`, `primary_owner`, `membership_admin`, and `managed`.

- `"statuses[]": optional array of "accepted" or "expired" or "pending"`

  Filter to Invites whose `status` equals any of the supplied values. Repeat the parameter to supply more than one value. Omit it to return `pending`, `accepted`, and `expired` Invites.

  - `"accepted"`

  - `"expired"`

  - `"pending"`
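
The array filters are sent by repeating the parameter in the query string. The sketch below requests pending invites for two roles at one address; the helper name is hypothetical, and repeated values of one filter widen the result.

```bash
# Hypothetical helper. Usage: find_pending_invites EMAIL
# -G sends the data as a query string; %5B%5D is the percent-encoded form of [].
find_pending_invites() {
  curl -sS -G https://api.anthropic.com/v1/organizations/invites \
      -H 'anthropic-version: 2026-10-21' \
      -H "Authorization: Bearer $ANTHROPIC_API_KEY" \
      --data-urlencode "email=$1" \
      --data-urlencode 'roles%5B%5D=user' \
      --data-urlencode 'roles%5B%5D=developer' \
      --data-urlencode 'statuses%5B%5D=pending'
}
```

`--data-urlencode` encodes only the value after the first `=`, so characters such as `+` in an email address survive, and the parameter names are written already encoded. The `developer` role applies to Console and API organizations.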

### Headers

- `"anthropic-version": optional string`

  The version of the Claude API you want to use.

  Read more about [versioning and our version history](https://platform.claude.com/docs/en/api/versioning?sdk=http).

### Returns

- `data: array of BetaOrganizationInvite`

  - `type: "invite"`

    Object type.

    For Invites, this is always `"invite"`.

    default: invite

  - `id: string`

    ID of the Invite.

  - `accepted_at: string or null`

    RFC 3339 datetime string indicating when the Invite was accepted, or null if it has not been accepted.

    format: date-time

  - `created_by: BetaOrganizationInviteActor or null`

    Who sent the Invite: a User, a service account, an Admin API key, an API key, or Anthropic. Null if the sender isn't recorded.

    - `BetaOrganizationInviteUserActor object`

      - `type: "user_actor"`

        Actor type. Always `"user_actor"` for a User.

        default: user_actor

      - `user_id: string`

        ID of the User who sent the Invite.

    - `BetaOrganizationInviteServiceAccountActor object`

      - `type: "service_account_actor"`

        Actor type. Always `"service_account_actor"` for a service account.

        default: service_account_actor

      - `service_account_id: string`

        ID of the service account that sent the Invite.

    - `BetaOrganizationInviteAdminAPIKeyActor object`

      - `type: "admin_api_key_actor"`

        Actor type. Always `"admin_api_key_actor"` for an Admin API key.

        default: admin_api_key_actor

      - `admin_api_key_id: string`

        ID of the Admin API key that sent the Invite.

    - `BetaOrganizationInviteAPIActor object`

      - `type: "api_actor"`

        Actor type. Always `"api_actor"` for an API key.

        default: api_actor

      - `api_key_id: string`

        ID of the API key that sent the Invite.

    - `BetaOrganizationInviteAnthropicActor object`

      - `type: "anthropic_actor"`

        Actor type. Always `"anthropic_actor"` for Anthropic staff.

        default: anthropic_actor

      - `email_address: unknown or null`

        Always null. Anthropic staff aren't named.

  - `email: string`

    Email of the User being invited.

  - `expires_at: string`

    RFC 3339 datetime string indicating when the Invite expires.

    format: date-time

  - `invited_at: string`

    RFC 3339 datetime string indicating when the Invite was created.

    format: date-time

  - `rbac_group_ids: array of string`

    RBAC group IDs recorded on the Invite (Claude Enterprise organizations), to be assigned to the User when the Invite is accepted. `[]` when none.

  - `role: BetaOrganizationRole`

    Organization role of the User.

    - `"admin"`

    - `"billing"`

    - `"claude_code_user"`

    - `"developer"`

    - `"managed"`

    - `"membership_admin"`

    - `"owner"`

    - `"primary_owner"`

    - `"user"`

  - `status: "accepted" or "deleted" or "expired" or "pending"`

    Status of the Invite.

    - `"accepted"`

    - `"deleted"`

    - `"expired"`

    - `"pending"`

- `first_id: string or null`

  First ID in the `data` list. Can be used as the `before_id` for the previous page.

- `has_more: boolean`

  Indicates whether there are more results in the requested page direction.

- `last_id: string or null`

  Last ID in the `data` list. Can be used as the `after_id` for the next page.
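
Forward pagination passes each page's `last_id` as the next request's `after_id` until `has_more` is false. This is a minimal sketch with a hypothetical helper name; the `grep` and `sed` parsing assumes `has_more` and `last_id` each appear once per page, and a JSON parser is safer in production.

```bash
# Hypothetical helper: print the body of every page of invites in order.
list_all_invites() {
  after_id=""
  while :; do
    # The after_id cursor is added only once a previous page has supplied one.
    page=$(curl -sS --fail -G https://api.anthropic.com/v1/organizations/invites \
        -H 'anthropic-version: 2026-10-21' \
        -H "Authorization: Bearer $ANTHROPIC_API_KEY" \
        -d limit=1000 \
        ${after_id:+-d "after_id=$after_id"}) || return 1
    printf '%s\n' "$page"

    # Stop when the API reports no more results in this direction.
    printf '%s' "$page" | grep -Eq '"has_more"[[:space:]]*:[[:space:]]*true' || break

    # Assumption: "last_id" occurs once per page. A null value yields an empty string.
    after_id=$(printf '%s' "$page" | tr -d '\n' |
        sed -n 's/.*"last_id"[[:space:]]*:[[:space:]]*"\([^"]*\)".*/\1/p')
    [ -n "$after_id" ] || break
  done
}
```

Using the maximum `limit` of `1000` keeps the number of requests low. Paging backward works the same way with `first_id` and `before_id`.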

### Example

```bash
curl https://api.anthropic.com/v1/organizations/invites \
    -H 'anthropic-version: 2026-10-21' \
    -H "Authorization: Bearer $ANTHROPIC_API_KEY"
```

#### Response (200)

```json
{
  "data": [
    {
      "id": "invite_015gWxCN9Hfg2QhZwTK7Mdeu",
      "accepted_at": "2019-12-27T18:11:19.117Z",
      "created_by": {
        "type": "user_actor",
        "user_id": "user_01WxYzAbCdEfGhJkMnPqRsTu"
      },
      "email": "user@example.com",
      "expires_at": "2024-11-20T23:58:27.427722Z",
      "invited_at": "2024-10-30T23:58:27.427722Z",
      "rbac_group_ids": [
        "string"
      ],
      "role": "admin",
      "status": "pending",
      "type": "invite"
    }
  ],
  "first_id": "first_id",
  "has_more": true,
  "last_id": "last_id"
}
```

## Get Invite

**GET** `/v1/organizations/invites/{invite_id}`

Retrieve an invite by ID.

### Path parameters

- `invite_id: string`

  ID of the Invite.

### Headers

- `"anthropic-version": optional string`

  The version of the Claude API you want to use.

  Read more about [versioning and our version history](https://platform.claude.com/docs/en/api/versioning?sdk=http).

### Returns

- `BetaOrganizationInvite object`

  - `type: "invite"`

    Object type.

    For Invites, this is always `"invite"`.

    default: invite

  - `id: string`

    ID of the Invite.

  - `accepted_at: string or null`

    RFC 3339 datetime string indicating when the Invite was accepted, or null if it has not been accepted.

    format: date-time

  - `created_by: BetaOrganizationInviteActor or null`

    Who sent the Invite: a User, a service account, an Admin API key, an API key, or Anthropic. Null if the sender isn't recorded.

    - `BetaOrganizationInviteUserActor object`

      - `type: "user_actor"`

        Actor type. Always `"user_actor"` for a User.

        default: user_actor

      - `user_id: string`

        ID of the User who sent the Invite.

    - `BetaOrganizationInviteServiceAccountActor object`

      - `type: "service_account_actor"`

        Actor type. Always `"service_account_actor"` for a service account.

        default: service_account_actor

      - `service_account_id: string`

        ID of the service account that sent the Invite.

    - `BetaOrganizationInviteAdminAPIKeyActor object`

      - `type: "admin_api_key_actor"`

        Actor type. Always `"admin_api_key_actor"` for an Admin API key.

        default: admin_api_key_actor

      - `admin_api_key_id: string`

        ID of the Admin API key that sent the Invite.

    - `BetaOrganizationInviteAPIActor object`

      - `type: "api_actor"`

        Actor type. Always `"api_actor"` for an API key.

        default: api_actor

      - `api_key_id: string`

        ID of the API key that sent the Invite.

    - `BetaOrganizationInviteAnthropicActor object`

      - `type: "anthropic_actor"`

        Actor type. Always `"anthropic_actor"` for Anthropic staff.

        default: anthropic_actor

      - `email_address: unknown or null`

        Always null. Anthropic staff aren't named.

  - `email: string`

    Email of the User being invited.

  - `expires_at: string`

    RFC 3339 datetime string indicating when the Invite expires.

    format: date-time

  - `invited_at: string`

    RFC 3339 datetime string indicating when the Invite was created.

    format: date-time

  - `rbac_group_ids: array of string`

    RBAC group IDs recorded on the Invite (Claude Enterprise organizations), to be assigned to the User when the Invite is accepted. `[]` when none.

  - `role: BetaOrganizationRole`

    Organization role of the User.

    - `"admin"`

    - `"billing"`

    - `"claude_code_user"`

    - `"developer"`

    - `"managed"`

    - `"membership_admin"`

    - `"owner"`

    - `"primary_owner"`

    - `"user"`

  - `status: "accepted" or "deleted" or "expired" or "pending"`

    Status of the Invite.

    - `"accepted"`

    - `"deleted"`

    - `"expired"`

    - `"pending"`

### Example

```bash
curl "https://api.anthropic.com/v1/organizations/invites/$INVITE_ID" \
    -H 'anthropic-version: 2026-10-21' \
    -H "Authorization: Bearer $ANTHROPIC_API_KEY"
```

#### Response (200)

```json
{
  "id": "invite_015gWxCN9Hfg2QhZwTK7Mdeu",
  "accepted_at": "2019-12-27T18:11:19.117Z",
  "created_by": {
    "type": "user_actor",
    "user_id": "user_01WxYzAbCdEfGhJkMnPqRsTu"
  },
  "email": "user@example.com",
  "expires_at": "2024-11-20T23:58:27.427722Z",
  "invited_at": "2024-10-30T23:58:27.427722Z",
  "rbac_group_ids": [
    "string"
  ],
  "role": "admin",
  "status": "pending",
  "type": "invite"
}
```

## Delete Invite

**DELETE** `/v1/organizations/invites/{invite_id}`

Delete a pending invite.

### Path parameters

- `invite_id: string`

  ID of the Invite.

### Headers

- `"anthropic-version": optional string`

  The version of the Claude API you want to use.

  Read more about [versioning and our version history](https://platform.claude.com/docs/en/api/versioning?sdk=http).

### Returns

- `type: "invite_deleted"`

  Deleted object type.

  For Invites, this is always `"invite_deleted"`.

  default: invite_deleted

- `invite_id: string`

  ID of the Invite.

- `id: string`

  **Deprecated**: Use `invite_id` instead; `id` always has the same value.

  ID of the Invite.

### Errors

Any method can also return the general [HTTP errors](https://platform.claude.com/docs/en/api/errors?sdk=http).

Each code below is the value of `error.details.error_code` in the response body.

- `sandbox_egress_restricted` (HTTP status 403)

  The request came from a Claude sandbox with restricted network access, and such sandboxes cannot make this request. Send it from outside the sandbox, or from a sandbox with unrestricted network access.

### Example

```bash
curl "https://api.anthropic.com/v1/organizations/invites/$INVITE_ID" \
    -X DELETE \
    -H 'anthropic-version: 2026-10-21' \
    -H "Authorization: Bearer $ANTHROPIC_API_KEY"
```

#### Response (200)

```json
{
  "id": "invite_015gWxCN9Hfg2QhZwTK7Mdeu",
  "invite_id": "invite_015gWxCN9Hfg2QhZwTK7Mdeu",
  "type": "invite_deleted"
}
```
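
Because this endpoint deletes pending invites, a script can fetch the invite first and delete it only when its `status` is `pending`. This is a minimal sketch with a hypothetical helper name; it reads `invite_id` rather than the deprecated `id`, and its `sed` parsing assumes each key appears once in the body.

```bash
# Hypothetical helper. Usage: delete_invite_if_pending INVITE_ID
# Prints the deleted invite's ID, or reports the status and returns 1 without deleting.
delete_invite_if_pending() {
  url="https://api.anthropic.com/v1/organizations/invites/$1"

  invite=$(curl -sS --fail "$url" \
      -H 'anthropic-version: 2026-10-21' \
      -H "Authorization: Bearer $ANTHROPIC_API_KEY") || return 1

  # Assumption: "status" occurs once in the invite object.
  invite_status=$(printf '%s' "$invite" | tr -d '\n' |
      sed -n 's/.*"status"[[:space:]]*:[[:space:]]*"\([^"]*\)".*/\1/p')
  if [ "$invite_status" != "pending" ]; then
    echo "not deleting $1: status is $invite_status" >&2
    return 1
  fi

  deleted=$(curl -sS --fail "$url" \
      -X DELETE \
      -H 'anthropic-version: 2026-10-21' \
      -H "Authorization: Bearer $ANTHROPIC_API_KEY") || return 1

  # Read invite_id; the id field is deprecated.
  printf '%s' "$deleted" | tr -d '\n' |
      sed -n 's/.*"invite_id"[[:space:]]*:[[:space:]]*"\([^"]*\)".*/\1/p'
}
```

The check and the delete are separate requests, so the invite could be accepted between them; callers should still handle a failed delete.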

## Domain types

### Beta Organization Invite

- `BetaOrganizationInvite object`

  - `type: "invite"`

    Object type.

    For Invites, this is always `"invite"`.

    default: invite

  - `id: string`

    ID of the Invite.

  - `accepted_at: string or null`

    RFC 3339 datetime string indicating when the Invite was accepted, or null if it has not been accepted.

    format: date-time

  - `created_by: BetaOrganizationInviteActor or null`

    Who sent the Invite: a User, a service account, an Admin API key, an API key, or Anthropic. Null if the sender isn't recorded.

    - `BetaOrganizationInviteUserActor object`

      - `type: "user_actor"`

        Actor type. Always `"user_actor"` for a User.

        default: user_actor

      - `user_id: string`

        ID of the User who sent the Invite.

    - `BetaOrganizationInviteServiceAccountActor object`

      - `type: "service_account_actor"`

        Actor type. Always `"service_account_actor"` for a service account.

        default: service_account_actor

      - `service_account_id: string`

        ID of the service account that sent the Invite.

    - `BetaOrganizationInviteAdminAPIKeyActor object`

      - `type: "admin_api_key_actor"`

        Actor type. Always `"admin_api_key_actor"` for an Admin API key.

        default: admin_api_key_actor

      - `admin_api_key_id: string`

        ID of the Admin API key that sent the Invite.

    - `BetaOrganizationInviteAPIActor object`

      - `type: "api_actor"`

        Actor type. Always `"api_actor"` for an API key.

        default: api_actor

      - `api_key_id: string`

        ID of the API key that sent the Invite.

    - `BetaOrganizationInviteAnthropicActor object`

      - `type: "anthropic_actor"`

        Actor type. Always `"anthropic_actor"` for Anthropic staff.

        default: anthropic_actor

      - `email_address: unknown or null`

        Always null. Anthropic staff aren't named.

  - `email: string`

    Email of the User being invited.

  - `expires_at: string`

    RFC 3339 datetime string indicating when the Invite expires.

    format: date-time

  - `invited_at: string`

    RFC 3339 datetime string indicating when the Invite was created.

    format: date-time

  - `rbac_group_ids: array of string`

    RBAC group IDs recorded on the Invite (Claude Enterprise organizations), to be assigned to the User when the Invite is accepted. `[]` when none.

  - `role: BetaOrganizationRole`

    Organization role of the User.

    - `"admin"`

    - `"billing"`

    - `"claude_code_user"`

    - `"developer"`

    - `"managed"`

    - `"membership_admin"`

    - `"owner"`

    - `"primary_owner"`

    - `"user"`

  - `status: "accepted" or "deleted" or "expired" or "pending"`

    Status of the Invite.

    - `"accepted"`

    - `"deleted"`

    - `"expired"`

    - `"pending"`

### Beta Organization Invite Actor

- `BetaOrganizationInviteActor = BetaOrganizationInviteUserActor or BetaOrganizationInviteServiceAccountActor or BetaOrganizationInviteAdminAPIKeyActor or 2 more`

  - `BetaOrganizationInviteUserActor object`

    - `type: "user_actor"`

      Actor type. Always `"user_actor"` for a User.

      default: user_actor

    - `user_id: string`

      ID of the User who sent the Invite.

  - `BetaOrganizationInviteServiceAccountActor object`

    - `type: "service_account_actor"`

      Actor type. Always `"service_account_actor"` for a service account.

      default: service_account_actor

    - `service_account_id: string`

      ID of the service account that sent the Invite.

  - `BetaOrganizationInviteAdminAPIKeyActor object`

    - `type: "admin_api_key_actor"`

      Actor type. Always `"admin_api_key_actor"` for an Admin API key.

      default: admin_api_key_actor

    - `admin_api_key_id: string`

      ID of the Admin API key that sent the Invite.

  - `BetaOrganizationInviteAPIActor object`

    - `type: "api_actor"`

      Actor type. Always `"api_actor"` for an API key.

      default: api_actor

    - `api_key_id: string`

      ID of the API key that sent the Invite.

  - `BetaOrganizationInviteAnthropicActor object`

    - `type: "anthropic_actor"`

      Actor type. Always `"anthropic_actor"` for Anthropic staff.

      default: anthropic_actor

    - `email_address: unknown or null`

      Always null. Anthropic staff aren't named.
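
The actor is a tagged union: `type` determines which ID field is present. The sketch below dispatches on `type` for a `created_by` value passed on its own; the helper names and output labels are hypothetical, and the `sed` lookup assumes a flat object with unescaped string values.

```bash
# Hypothetical helper. Usage: json_string_field KEY JSON
# Assumption: flat object, each key once, string values without escaped quotes.
json_string_field() {
  printf '%s' "$2" | tr -d '\n' |
      sed -n "s/.*\"$1\"[[:space:]]*:[[:space:]]*\"\([^\"]*\)\".*/\1/p"
}

# Hypothetical helper: describe who sent an invite from its created_by JSON value.
describe_sender() {
  actor_type=$(json_string_field type "$1")
  case "$actor_type" in
    user_actor)            echo "user $(json_string_field user_id "$1")" ;;
    service_account_actor) echo "service account $(json_string_field service_account_id "$1")" ;;
    admin_api_key_actor)   echo "admin API key $(json_string_field admin_api_key_id "$1")" ;;
    api_actor)             echo "API key $(json_string_field api_key_id "$1")" ;;
    anthropic_actor)       echo "Anthropic" ;;    # staff are never named
    "")                    echo "not recorded" ;; # created_by was null
    *)                     echo "unknown actor type: $actor_type" ;;
  esac
}
```

The final branch keeps the script from misreporting a sender if it meets an actor type not listed here.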

### Beta Organization Invite Admin API Key Actor

- `BetaOrganizationInviteAdminAPIKeyActor object`

  - `type: "admin_api_key_actor"`

    Actor type. Always `"admin_api_key_actor"` for an Admin API key.

    default: admin_api_key_actor

  - `admin_api_key_id: string`

    ID of the Admin API key that sent the Invite.

### Beta Organization Invite Anthropic Actor

- `BetaOrganizationInviteAnthropicActor object`

  - `type: "anthropic_actor"`

    Actor type. Always `"anthropic_actor"` for Anthropic staff.

    default: anthropic_actor

  - `email_address: unknown or null`

    Always null. Anthropic staff aren't named.

### Beta Organization Invite API Actor

- `BetaOrganizationInviteAPIActor object`

  - `type: "api_actor"`

    Actor type. Always `"api_actor"` for an API key.

    default: api_actor

  - `api_key_id: string`

    ID of the API key that sent the Invite.

### Beta Organization Invite Service Account Actor

- `BetaOrganizationInviteServiceAccountActor object`

  - `type: "service_account_actor"`

    Actor type. Always `"service_account_actor"` for a service account.

    default: service_account_actor

  - `service_account_id: string`

    ID of the service account that sent the Invite.

### Beta Organization Invite User Actor

- `BetaOrganizationInviteUserActor object`

  - `type: "user_actor"`

    Actor type. Always `"user_actor"` for a User.

    default: user_actor

  - `user_id: string`

    ID of the User who sent the Invite.

### Invite Delete Response

- `InviteDeleteResponse object`

  - `type: "invite_deleted"`

    Deleted object type.

    For Invites, this is always `"invite_deleted"`.

    default: invite_deleted

  - `invite_id: string`

    ID of the Invite.

  - `id: string`

    **Deprecated**: Use `invite_id` instead; `id` always has the same value.

    ID of the Invite.