---
title: IP Allowlist
url: https://platform.claude.com/docs/en/api/beta/organization/ip_allowlist
---

# IP Allowlist

## Get IP Allowlist

**GET** `/v1/organizations/ip_allowlist`

Retrieve the organization's IP allowlist and whether it is enforced.

**Accepted credentials:**

- In a Claude Enterprise organization: an organization-level Admin API key with the `read:ip_allowlist`, `write:ip_allowlist`, or `read:org_audit` scope.

- In a Claude Console organization: an Admin API key, an OAuth access token with the `org:admin` scope, or a personal key or service account key that isn't scoped to a workspace and whose linked account has the admin role.

While the list is enforced and holds at least one range, a request from an address outside it returns `403`.

Every request must include the beta header `anthropic-beta: admin-ip-allowlist-2026-10-22`. A request without it, or from an organization not enabled for this beta, returns `404`. The IP Allowlist API is in beta and is available to Claude Enterprise and Claude Console organizations. It is not available to organizations managed through a cloud provider.
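
A minimal sketch of a read that sends the required beta header, using only the Python standard library. The URL, headers, and environment variable match this endpoint's curl example. The helper names `build_get_request` and `get_ip_allowlist` and the 30-second timeout are assumptions for illustration, not part of an SDK.

```python
import json
import os
import urllib.request

URL = "https://api.anthropic.com/v1/organizations/ip_allowlist"


def build_get_request(api_key: str) -> urllib.request.Request:
    """Hypothetical helper: build the GET request without sending it."""
    return urllib.request.Request(
        URL,
        method="GET",
        headers={
            "anthropic-version": "2026-10-21",
            # Without this beta header, the endpoint returns 404.
            "anthropic-beta": "admin-ip-allowlist-2026-10-22",
            "Authorization": f"Bearer {api_key}",
        },
    )


def get_ip_allowlist() -> dict:
    """Hypothetical helper: send the request and parse the JSON body."""
    request = build_get_request(os.environ["ANTHROPIC_API_KEY"])
    # The timeout value is an assumption. urlopen raises HTTPError on 403 or 404.
    with urllib.request.urlopen(request, timeout=30) as response:
        return json.load(response)
```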

### Headers

- `"anthropic-version": optional string`

  The version of the Claude API you want to use.

  Read more about [versioning and our version history](https://platform.claude.com/docs/en/api/versioning?sdk=http).

- `"anthropic-beta": array of AnthropicBeta`

  This endpoint is in beta: requests must send `admin-ip-allowlist-2026-10-22` in this header.

  - `string`

  - `"computer-use-2024-10-22"`

  - `"computer-use-2025-01-24"`

  - `"output-128k-2025-02-19"`

  - `"mcp-client-2025-04-04"`

  - `"mcp-client-2025-11-20"`

  - `"dev-full-thinking-2025-05-14"`

  - `"interleaved-thinking-2025-05-14"`

  - `"code-execution-2025-05-22"`

  - `"context-1m-2025-08-07"`

  - `"context-management-2025-06-27"`

  - `"model-context-window-exceeded-2025-08-26"`

  - `"fast-mode-2026-02-01"`

  - `"output-300k-2026-03-24"`

  - `"user-profiles-2026-03-24"`

  - `"user-profiles-2026-08-18"`

  - `"user-profiles-2026-09-04"`

  - `"advisor-tool-2026-03-01"`

  - `"managed-agents-2026-04-01"`

  - `"dreaming-2026-04-21"`

  - `"thinking-token-count-2026-05-13"`

  - `"server-side-fallback-2026-06-01"`

  - `"server-side-fallback-2026-07-01"`

  - `"fallback-credit-2026-06-01"`

  - `"fallback-credit-2026-07-01"`

  - `"agent-memory-2026-07-22"`

  - `"mid-conversation-tool-changes-2026-07-01"`

  - `"compact-2026-01-12"`

  - `"computer-use-2025-11-24"`

  - `"mcp-tunnels-2026-06-22"`

  - `"structured-outputs-2025-11-13"`

  - `"task-budgets-2026-03-13"`

  - `"thinking-display-updates-2026-08-18"`

  - `"mid-conversation-output-config-2026-07-01"`

  - `"thinking-binding-controls-2026-08-01"`

  - `"mid-conversation-system-clear-at-2026-08-21"`

  - `"compact-2026-09-04"`

  - `"inline-tools-2026-09-15"`

  - `"mcp-client-2026-09-15"`

  - `"ce-plugins-2026-09-01"`

  - `"spend-limit-reads-2026-09-26"`

  - `"telemetry-destinations-2026-08-11"`

  - `"webhooks-2026-10-07"`

  - `"admin-user-sign-out-2026-10-08"`

  - `"message-threads-2026-08-12"`

  - `"analytics-usage-cost-2026-08-24"`

  - `"experimental-claude-tag-2026-10-21"`

  - `"admin-ip-allowlist-2026-10-22"`

  - `"ce-claude-code-managed-settings-2026-10-06"`

  - `"ce-connectors-2026-09-16"`

  - `"ce-project-tags-2026-10-09"`

  - `"efs-2026-10-01"`

  - `"google-managed-data-controls-2026-09-01"`

  - `"mcp-client-2026-11-21"`

  - `"platform-efs-attestation-2026-11-05"`

  - `"resumption-2026-10-08"`

  - `"thinking-display-titles-2026-12-01"`

  - `"user-profiles-billing-2026-10-01"`

### Returns

- `BetaIPAllowlist object`

  The organization's IP allowlist.

  - `type: "ip_allowlist"`

    default: ip_allowlist

  - `enforcement: BetaIPAllowlistEnforcement`

    Whether the list is enforced. Read-only: turn enforcement on or off in the organization's settings.

    - `BetaIPAllowlistEnforcementEnabled object`

      The organization's allowlist is enforced.

      - `type: "enabled"`

        default: enabled

      - `admin_access: BetaIPAllowlistAdminAccess`

        Whether people who manage the list may open its settings page from an address outside it, where that page is available. This does not exempt API keys.

        - `BetaIPAllowlistAdminAccessAnyAddress object`

          People who manage the list may open its settings page from any address.

          - `type: "any_address"`

            default: any_address

        - `BetaIPAllowlistAdminAccessListedAddressesOnly object`

          People who manage the list must open its settings page from a listed address.

          - `type: "listed_addresses_only"`

            default: listed_addresses_only

    - `BetaIPAllowlistEnforcementDisabled object`

      The organization's allowlist is not enforced.

      - `type: "disabled"`

        default: disabled

  - `ip_ranges: array of string`

    The allowed ranges in CIDR notation, sorted as text.

  - `ip_ranges_version: string`

    An opaque version identifier for `ip_ranges`. Send it with a replace request so that the request cannot overwrite a change made since this read.

### Errors

Any method can also return the general [HTTP errors](https://platform.claude.com/docs/en/api/errors?sdk=http).

Each code below is the value of `error.details.error_code` in the response body.

- `organization_type_not_supported` (HTTP status 400)

  The endpoint does not support the organization's type. Each endpoint's description says which organization types it supports.

- `ip_not_in_allowed_range` (HTTP status 403)

  The organization's IP allowlist is enforced, and the request came from an address outside it or from an unknown address.

- `sandbox_egress_restricted` (HTTP status 403)

  The request came from a Claude sandbox with restricted network access, and such a sandbox is not allowed to make this request. Send it from outside the sandbox, or from a sandbox with unrestricted network access.
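
One way to read these codes, sketched under the assumption that a general HTTP error might not carry `error.details.error_code` at all. The helper name `get_error_code` is hypothetical, and the sample body is trimmed to the one path this page documents.

```python
import json
from typing import Optional


def get_error_code(body: str) -> Optional[str]:
    """Hypothetical helper: return error.details.error_code, or None if absent."""
    try:
        node = json.loads(body)
    except json.JSONDecodeError:
        return None  # The body is not JSON.
    for key in ("error", "details", "error_code"):
        # Assumption: any level of the path can be missing on a general error.
        if not isinstance(node, dict):
            return None
        node = node.get(key)
    return node if isinstance(node, str) else None


# Illustrative body, reduced to the documented path.
sample = '{"error": {"details": {"error_code": "ip_not_in_allowed_range"}}}'
print(get_error_code(sample))  # prints ip_not_in_allowed_range
```

The code matters because one status covers several causes: both `ip_not_in_allowed_range` and `sandbox_egress_restricted` return `403`.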

### Example

```bash
curl https://api.anthropic.com/v1/organizations/ip_allowlist \
    -H 'anthropic-version: 2026-10-21' \
    -H 'anthropic-beta: admin-ip-allowlist-2026-10-22' \
    -H "Authorization: Bearer $ANTHROPIC_API_KEY"
```

#### Response (200)

```json
{
  "enforcement": {
    "admin_access": {
      "type": "any_address"
    },
    "type": "enabled"
  },
  "ip_ranges": [
    "192.0.2.0/24",
    "2001:db8::/48"
  ],
  "ip_ranges_version": "308c1d686d21b8f5ba8ad995ce27a5c68ffb2278b0979e6446406b4fdb02a5ae",
  "type": "ip_allowlist"
}
```
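
`enforcement` is a union, and only its `enabled` variant lists `admin_access`, so a client should check `type` first. A minimal sketch follows; the helper name `describe_enforcement`, its output strings, and the fallback for an unrecognized type are assumptions.

```python
def describe_enforcement(allowlist: dict) -> str:
    """Hypothetical helper: summarize the enforcement field of a parsed response."""
    enforcement = allowlist["enforcement"]
    if enforcement["type"] == "disabled":
        return "not enforced"
    if enforcement["type"] == "enabled":
        # admin_access is read only on the enabled variant.
        return f"enforced, admin access: {enforcement['admin_access']['type']}"
    # Assumption: report an unknown type instead of failing on it.
    return f"unrecognized enforcement type: {enforcement['type']}"


response = {"enforcement": {"admin_access": {"type": "any_address"}, "type": "enabled"}}
print(describe_enforcement(response))  # prints enforced, admin access: any_address
```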

## Replace IP Allowlist

**POST** `/v1/organizations/ip_allowlist`

Replace the organization's IP allowlist with a new list in one atomic write. Any range the request leaves out is removed. A replace does not turn enforcement on or off.

Send the `ip_ranges_version` from the read your change is based on. If the list has changed since that read and the request would change it, the request returns `409` with the error code `ip_allowlist_version_mismatch`. In that case, read the list again, reapply your change to it, and send the result with the new `ip_ranges_version`.
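
This read, change, and replace cycle can be sketched as a bounded retry loop. All names here are hypothetical: `read` and `replace` stand in for your own GET and POST calls, and `replace` is assumed to raise `VersionMismatch` on the `409` code above. The limit of three attempts is also an assumption.

```python
from typing import Callable


class VersionMismatch(Exception):
    """Hypothetical: raised for 409 ip_allowlist_version_mismatch."""


def update_allowlist(
    read: Callable[[], dict],
    replace: Callable[[list, str], dict],
    change: Callable[[list], list],
    max_attempts: int = 3,  # Assumed limit.
) -> dict:
    """Hypothetical helper: apply change to the latest list, retrying on conflict."""
    for _ in range(max_attempts):
        current = read()
        # Reapply the change to the fresh list on every attempt.
        desired = change(list(current["ip_ranges"]))
        try:
            return replace(desired, current["ip_ranges_version"])
        except VersionMismatch:
            continue  # Someone else wrote first, so read again.
    raise RuntimeError("the list kept changing; no update was saved")


def add_range(cidr: str) -> Callable[[list], list]:
    """Hypothetical helper: a change that adds cidr (assumed normalized) if missing."""
    return lambda ranges: ranges if cidr in ranges else ranges + [cidr]
```

Passing the change as a function, rather than a finished list, keeps ranges that another writer added between attempts.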

While the list is enforced, it cannot be empty and must include the address the request comes from. Only that address is checked, so a replace can still shut out your other systems. A change normally takes effect within about 15 minutes but can take longer. Until it does, a removed range can still be accepted and an added one refused, so wait before you move traffic to a new range.
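
Because the API checks only the calling address, a client can check its other systems locally before it sends a replace. A minimal sketch, assuming you keep your own inventory of outbound addresses; the helper name `uncovered_addresses` and the sample addresses are hypothetical.

```python
import ipaddress


def uncovered_addresses(ip_ranges: list, addresses: list) -> list:
    """Hypothetical helper: return the addresses that no range contains."""
    networks = [ipaddress.ip_network(r, strict=False) for r in ip_ranges]
    return [
        address
        for address in addresses
        # An IPv4 address is never "in" an IPv6 network, and vice versa.
        if not any(ipaddress.ip_address(address) in network for network in networks)
    ]


new_list = ["192.0.2.0/24", "2001:db8::/48"]
systems = ["192.0.2.10", "198.51.100.7", "2001:db8::1"]  # Hypothetical inventory.
print(uncovered_addresses(new_list, systems))  # prints ['198.51.100.7']
```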

A request cannot grow the list past 1,000 ranges, and a new range can be no broader than `/8` in IPv4 or `/32` in IPv6. One request can add and remove up to 450 ranges in total, so make a larger change over several requests.
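
One possible way to split a large change into requests that respect these limits. The helper name `plan_replacements` is hypothetical, both input lists are assumed to be in normalized form already, and ordering additions before removals is a design choice of this sketch, not an API requirement.

```python
import ipaddress

MAX_CHANGES = 450  # Ranges added plus ranges removed, per request.
MAX_RANGES = 1000  # A request cannot grow the list past this size.
MIN_PREFIX = {4: 8, 6: 32}  # Broadest new range: /8 in IPv4, /32 in IPv6.


def plan_replacements(current: list, desired: list) -> list:
    """Hypothetical helper: return the full list to send in each request, in order."""
    adds = sorted(set(desired) - set(current))
    removes = sorted(set(current) - set(desired))
    for cidr in adds:
        network = ipaddress.ip_network(cidr)
        if network.prefixlen < MIN_PREFIX[network.version]:
            raise ValueError(f"{cidr} is too broad")

    # Design choice: schedule every addition ahead of the first removal.
    changes = [(True, r) for r in adds] + [(False, r) for r in removes]
    state, steps = set(current), []
    for start in range(0, len(changes), MAX_CHANGES):
        size_before = len(state)
        for is_add, cidr in changes[start:start + MAX_CHANGES]:
            if is_add:
                state.add(cidr)
            else:
                state.discard(cidr)
        # Reject a step that both grows the list and ends above the cap.
        if len(state) > max(size_before, MAX_RANGES):
            raise ValueError("a step would grow the list past 1,000 ranges")
        steps.append(sorted(state))
    return steps
```

Send the steps in order, each with the `ip_ranges_version` that the previous replace returned. If adding first would pass the cap, remove unused ranges in an earlier request.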

An SDK can retry a request automatically, so you can receive an error even though an earlier attempt was applied. After an error, wait a few seconds and read the list before you retry.
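
A minimal sketch of that check. `read` stands in for your own GET call; the helper name `already_applied` and the five-second default wait are assumptions. It compares parsed networks rather than strings, because the API returns ranges in a normalized form.

```python
import ipaddress
import time
from typing import Callable


def already_applied(
    read: Callable[[], dict],
    desired: list,
    wait_seconds: float = 5.0,  # Assumed value for "a few seconds".
) -> bool:
    """Hypothetical helper: after an error, report whether the list matches desired."""
    time.sleep(wait_seconds)

    def as_networks(ranges: list) -> set:
        # strict=False masks off host bits, so 10.0.0.5/24 equals 10.0.0.0/24.
        return {ipaddress.ip_network(r, strict=False) for r in ranges}

    return as_networks(read()["ip_ranges"]) == as_networks(desired)
```

If it returns `True`, there is nothing to retry. Otherwise, base the retry on a fresh read.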

**Accepted credentials:**

- In a Claude Enterprise organization: an organization-level Admin API key with the `write:ip_allowlist` scope.

- In a Claude Console organization: an Admin API key, an OAuth access token with the `org:admin` scope, or a personal key or service account key that isn't scoped to a workspace and whose linked account has the admin role.

While the list is enforced and holds at least one range, a request from an address outside it returns `403`.

Every request must include the beta header `anthropic-beta: admin-ip-allowlist-2026-10-22`. A request without it, or from an organization not enabled for this beta, returns `404`. The IP Allowlist API is in beta and is available to Claude Enterprise and Claude Console organizations. It is not available to organizations managed through a cloud provider.

### Headers

- `"anthropic-version": optional string`

  The version of the Claude API you want to use.

  Read more about [versioning and our version history](https://platform.claude.com/docs/en/api/versioning?sdk=http).

- `"anthropic-beta": array of AnthropicBeta`

  This endpoint is in beta: requests must send `admin-ip-allowlist-2026-10-22` in this header.

  - `string`

  - `"computer-use-2024-10-22"`

  - `"computer-use-2025-01-24"`

  - `"output-128k-2025-02-19"`

  - `"mcp-client-2025-04-04"`

  - `"mcp-client-2025-11-20"`

  - `"dev-full-thinking-2025-05-14"`

  - `"interleaved-thinking-2025-05-14"`

  - `"code-execution-2025-05-22"`

  - `"context-1m-2025-08-07"`

  - `"context-management-2025-06-27"`

  - `"model-context-window-exceeded-2025-08-26"`

  - `"fast-mode-2026-02-01"`

  - `"output-300k-2026-03-24"`

  - `"user-profiles-2026-03-24"`

  - `"user-profiles-2026-08-18"`

  - `"user-profiles-2026-09-04"`

  - `"advisor-tool-2026-03-01"`

  - `"managed-agents-2026-04-01"`

  - `"dreaming-2026-04-21"`

  - `"thinking-token-count-2026-05-13"`

  - `"server-side-fallback-2026-06-01"`

  - `"server-side-fallback-2026-07-01"`

  - `"fallback-credit-2026-06-01"`

  - `"fallback-credit-2026-07-01"`

  - `"agent-memory-2026-07-22"`

  - `"mid-conversation-tool-changes-2026-07-01"`

  - `"compact-2026-01-12"`

  - `"computer-use-2025-11-24"`

  - `"mcp-tunnels-2026-06-22"`

  - `"structured-outputs-2025-11-13"`

  - `"task-budgets-2026-03-13"`

  - `"thinking-display-updates-2026-08-18"`

  - `"mid-conversation-output-config-2026-07-01"`

  - `"thinking-binding-controls-2026-08-01"`

  - `"mid-conversation-system-clear-at-2026-08-21"`

  - `"compact-2026-09-04"`

  - `"inline-tools-2026-09-15"`

  - `"mcp-client-2026-09-15"`

  - `"ce-plugins-2026-09-01"`

  - `"spend-limit-reads-2026-09-26"`

  - `"telemetry-destinations-2026-08-11"`

  - `"webhooks-2026-10-07"`

  - `"admin-user-sign-out-2026-10-08"`

  - `"message-threads-2026-08-12"`

  - `"analytics-usage-cost-2026-08-24"`

  - `"experimental-claude-tag-2026-10-21"`

  - `"admin-ip-allowlist-2026-10-22"`

  - `"ce-claude-code-managed-settings-2026-10-06"`

  - `"ce-connectors-2026-09-16"`

  - `"ce-project-tags-2026-10-09"`

  - `"efs-2026-10-01"`

  - `"google-managed-data-controls-2026-09-01"`

  - `"mcp-client-2026-11-21"`

  - `"platform-efs-attestation-2026-11-05"`

  - `"resumption-2026-10-08"`

  - `"thinking-display-titles-2026-12-01"`

  - `"user-profiles-billing-2026-10-01"`

### Body parameters

- `ip_ranges: array of string`

  Every range the list should hold, each an IPv4 or IPv6 range in CIDR notation or a single address. The response returns each range in a normalized form, so `10.0.0.5/24` becomes `10.0.0.0/24`.

  maxItems: 5000

- `ip_ranges_version: string`

  The `ip_ranges_version` from the read or replace this change is based on.
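
Two different strings can name the same network once normalized, which a client can catch before it sends the body. A minimal sketch using Python's `ipaddress` module; the helper name `normalize_ranges` is hypothetical.

```python
import ipaddress


def normalize_ranges(ip_ranges: list) -> list:
    """Hypothetical helper: normalize each range and reject duplicate networks."""
    seen = {}  # Normalized text mapped to the input that produced it.
    for raw in ip_ranges:
        network = str(ipaddress.ip_network(raw, strict=False))
        if network in seen:
            raise ValueError(f"{raw} and {seen[network]} are both {network}")
        seen[network] = raw
    return sorted(seen)  # Sort the normalized strings as text.


print(normalize_ranges(["192.0.2.7", "10.0.0.5/24"]))
# prints ['10.0.0.0/24', '192.0.2.7/32']
```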

### Returns

- `BetaIPAllowlist object`

  The organization's IP allowlist.

  - `type: "ip_allowlist"`

    default: ip_allowlist

  - `enforcement: BetaIPAllowlistEnforcement`

    Whether the list is enforced. Read-only: turn enforcement on or off in the organization's settings.

    - `BetaIPAllowlistEnforcementEnabled object`

      The organization's allowlist is enforced.

      - `type: "enabled"`

        default: enabled

      - `admin_access: BetaIPAllowlistAdminAccess`

        Whether people who manage the list may open its settings page from an address outside it, where that page is available. This does not exempt API keys.

        - `BetaIPAllowlistAdminAccessAnyAddress object`

          People who manage the list may open its settings page from any address.

          - `type: "any_address"`

            default: any_address

        - `BetaIPAllowlistAdminAccessListedAddressesOnly object`

          People who manage the list must open its settings page from a listed address.

          - `type: "listed_addresses_only"`

            default: listed_addresses_only

    - `BetaIPAllowlistEnforcementDisabled object`

      The organization's allowlist is not enforced.

      - `type: "disabled"`

        default: disabled

  - `ip_ranges: array of string`

    The allowed ranges in CIDR notation, sorted as text.

  - `ip_ranges_version: string`

    An opaque version identifier for `ip_ranges`. Send it with a replace request so that the request cannot overwrite a change made since this read.

### Errors

Any method can also return the general [HTTP errors](https://platform.claude.com/docs/en/api/errors?sdk=http).

Each code below is the value of `error.details.error_code` in the response body.

- `ip_allowlist_cannot_remove_last_range` (HTTP status 400)

  The list cannot be empty while it is enforced. Add a range, or turn enforcement off first.

- `ip_allowlist_duplicate_range` (HTTP status 400)

  Two elements of `ip_ranges` are the same network.

- `ip_allowlist_range_too_broad` (HTTP status 400)

  A range the request adds is broader than the API accepts (`/8` in IPv4 or `/32` in IPv6).

- `ip_allowlist_too_many_changes` (HTTP status 400)

  The request adds and removes more ranges in total than one request allows. Make the change over several requests.

- `ip_allowlist_too_many_ranges` (HTTP status 400)

  The list would grow past the maximum number of ranges it can hold.

- `ip_allowlist_would_lock_out` (HTTP status 400)

  The list is enforced, and the new list leaves out the address the request came from.

- `organization_type_not_supported` (HTTP status 400)

  The endpoint does not support the organization's type. Each endpoint's description says which organization types it supports.

- `ip_allowlist_changes_disabled` (HTTP status 403)

  Anthropic sets this organization's IP allowlist, so only Anthropic support can change it.

- `ip_not_in_allowed_range` (HTTP status 403)

  The organization's IP allowlist is enforced, and the request came from an address outside it or from an unknown address.

- `sandbox_egress_restricted` (HTTP status 403)

  The request came from a Claude sandbox with restricted network access, and such a sandbox is not allowed to make this request. Send it from outside the sandbox, or from a sandbox with unrestricted network access.

- `ip_allowlist_busy` (HTTP status 409)

  Other changes to the organization were in progress, so nothing was saved. Repeat the request.

- `ip_allowlist_version_mismatch` (HTTP status 409)

  The list has changed since `ip_ranges_version` was read, so nothing was saved. Read the list again.
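
The two `409` codes call for different recoveries, so a client might branch on the error code rather than the status. A sketch of one such mapping; the helper name `next_step`, the action labels, and the choice to stop on every other code are assumptions.

```python
from typing import Optional

# Hypothetical action labels, keyed by the documented error codes.
RECOVERY = {
    "ip_allowlist_busy": "repeat",  # Nothing was saved: repeat the request.
    "ip_allowlist_version_mismatch": "reread",  # Read again and reapply the change.
    "ip_allowlist_too_many_changes": "split",  # Spread the change over several requests.
}


def next_step(error_code: Optional[str]) -> str:
    """Hypothetical helper: choose a recovery action for a failed replace."""
    # Assumption: any other code needs a person or a corrected request.
    return RECOVERY.get(error_code, "stop")


print(next_step("ip_allowlist_version_mismatch"))  # prints reread
```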

### Example

```bash
curl https://api.anthropic.com/v1/organizations/ip_allowlist \
    -H 'Content-Type: application/json' \
    -H 'anthropic-version: 2026-10-21' \
    -H 'anthropic-beta: admin-ip-allowlist-2026-10-22' \
    -H "Authorization: Bearer $ANTHROPIC_API_KEY" \
    -d '{
          "ip_ranges": [
            "192.0.2.0/24",
            "2001:db8::/48"
          ],
          "ip_ranges_version": "308c1d686d21b8f5ba8ad995ce27a5c68ffb2278b0979e6446406b4fdb02a5ae"
        }'
```

#### Response (200)

```json
{
  "enforcement": {
    "admin_access": {
      "type": "any_address"
    },
    "type": "enabled"
  },
  "ip_ranges": [
    "192.0.2.0/24",
    "2001:db8::/48"
  ],
  "ip_ranges_version": "308c1d686d21b8f5ba8ad995ce27a5c68ffb2278b0979e6446406b4fdb02a5ae",
  "type": "ip_allowlist"
}
```

## Domain types

### Beta IP Allowlist

- `BetaIPAllowlist object`

  The organization's IP allowlist.

  - `type: "ip_allowlist"`

    default: ip_allowlist

  - `enforcement: BetaIPAllowlistEnforcement`

    Whether the list is enforced. Read-only: turn enforcement on or off in the organization's settings.

    - `BetaIPAllowlistEnforcementEnabled object`

      The organization's allowlist is enforced.

      - `type: "enabled"`

        default: enabled

      - `admin_access: BetaIPAllowlistAdminAccess`

        Whether people who manage the list may open its settings page from an address outside it, where that page is available. This does not exempt API keys.

        - `BetaIPAllowlistAdminAccessAnyAddress object`

          People who manage the list may open its settings page from any address.

          - `type: "any_address"`

            default: any_address

        - `BetaIPAllowlistAdminAccessListedAddressesOnly object`

          People who manage the list must open its settings page from a listed address.

          - `type: "listed_addresses_only"`

            default: listed_addresses_only

    - `BetaIPAllowlistEnforcementDisabled object`

      The organization's allowlist is not enforced.

      - `type: "disabled"`

        default: disabled

  - `ip_ranges: array of string`

    The allowed ranges in CIDR notation, sorted as text.

  - `ip_ranges_version: string`

    An opaque version identifier for `ip_ranges`. Send it with a replace request so that the request cannot overwrite a change made since this read.

### Beta IP Allowlist Admin Access

- `BetaIPAllowlistAdminAccess = BetaIPAllowlistAdminAccessAnyAddress or BetaIPAllowlistAdminAccessListedAddressesOnly`

  - `BetaIPAllowlistAdminAccessAnyAddress object`

    People who manage the list may open its settings page from any address.

    - `type: "any_address"`

      default: any_address

  - `BetaIPAllowlistAdminAccessListedAddressesOnly object`

    People who manage the list must open its settings page from a listed address.

    - `type: "listed_addresses_only"`

      default: listed_addresses_only

### Beta IP Allowlist Admin Access Any Address

- `BetaIPAllowlistAdminAccessAnyAddress object`

  People who manage the list may open its settings page from any address.

  - `type: "any_address"`

    default: any_address

### Beta IP Allowlist Admin Access Listed Addresses Only

- `BetaIPAllowlistAdminAccessListedAddressesOnly object`

  People who manage the list must open its settings page from a listed address.

  - `type: "listed_addresses_only"`

    default: listed_addresses_only

### Beta IP Allowlist Busy Error Details

- `BetaIPAllowlistBusyErrorDetails object`

  - `error_code: "ip_allowlist_busy"`

### Beta IP Allowlist Cannot Remove Last Range Error Details

- `BetaIPAllowlistCannotRemoveLastRangeErrorDetails object`

  - `error_code: "ip_allowlist_cannot_remove_last_range"`

### Beta IP Allowlist Changes Disabled Error Details

- `BetaIPAllowlistChangesDisabledErrorDetails object`

  - `error_code: "ip_allowlist_changes_disabled"`

### Beta IP Allowlist Duplicate Range Error Details

- `BetaIPAllowlistDuplicateRangeErrorDetails object`

  - `error_code: "ip_allowlist_duplicate_range"`

  - `ip_range: string`

    The network, normalized.

### Beta IP Allowlist Enforcement

- `BetaIPAllowlistEnforcement = BetaIPAllowlistEnforcementEnabled or BetaIPAllowlistEnforcementDisabled`

  - `BetaIPAllowlistEnforcementEnabled object`

    The organization's allowlist is enforced.

    - `type: "enabled"`

      default: enabled

    - `admin_access: BetaIPAllowlistAdminAccess`

      Whether people who manage the list may open its settings page from an address outside it, where that page is available. This does not exempt API keys.

      - `BetaIPAllowlistAdminAccessAnyAddress object`

        People who manage the list may open its settings page from any address.

        - `type: "any_address"`

          default: any_address

      - `BetaIPAllowlistAdminAccessListedAddressesOnly object`

        People who manage the list must open its settings page from a listed address.

        - `type: "listed_addresses_only"`

          default: listed_addresses_only

  - `BetaIPAllowlistEnforcementDisabled object`

    The organization's allowlist is not enforced.

    - `type: "disabled"`

      default: disabled

### Beta IP Allowlist Enforcement Disabled

- `BetaIPAllowlistEnforcementDisabled object`

  The organization's allowlist is not enforced.

  - `type: "disabled"`

    default: disabled

### Beta IP Allowlist Enforcement Enabled

- `BetaIPAllowlistEnforcementEnabled object`

  The organization's allowlist is enforced.

  - `type: "enabled"`

    default: enabled

  - `admin_access: BetaIPAllowlistAdminAccess`

    Whether people who manage the list may open its settings page from an address outside it, where that page is available. This does not exempt API keys.

    - `BetaIPAllowlistAdminAccessAnyAddress object`

      People who manage the list may open its settings page from any address.

      - `type: "any_address"`

        default: any_address

    - `BetaIPAllowlistAdminAccessListedAddressesOnly object`

      People who manage the list must open its settings page from a listed address.

      - `type: "listed_addresses_only"`

        default: listed_addresses_only

### Beta IP Allowlist Range Too Broad Error Details

- `BetaIPAllowlistRangeTooBroadErrorDetails object`

  - `error_code: "ip_allowlist_range_too_broad"`

  - `ip_range: string`

    The range, normalized.

  - `min_prefix_length: number`

    The shortest prefix length accepted for the range's IP version.

### Beta IP Allowlist Too Many Changes Error Details

- `BetaIPAllowlistTooManyChangesErrorDetails object`

  - `added: number`

    The number of ranges the request adds.

  - `error_code: "ip_allowlist_too_many_changes"`

  - `max_changes: number`

    The maximum number of changes one request can make.

  - `removed: number`

    The number of ranges the request removes.

### Beta IP Allowlist Too Many Ranges Error Details

- `BetaIPAllowlistTooManyRangesErrorDetails object`

  - `error_code: "ip_allowlist_too_many_ranges"`

  - `max_ranges: number`

    The maximum number of ranges the list can hold.

### Beta IP Allowlist Version Mismatch Error Details

- `BetaIPAllowlistVersionMismatchErrorDetails object`

  - `error_code: "ip_allowlist_version_mismatch"`

### Beta IP Allowlist Would Lock Out Error Details

- `BetaIPAllowlistWouldLockOutErrorDetails object`

  - `current_ip: string`

    The address the request came from.

  - `error_code: "ip_allowlist_would_lock_out"`

## Errors

### ip_allowlist_cannot_remove_last_range

HTTP status 400

- `error_code: "ip_allowlist_cannot_remove_last_range"`

  The list cannot be empty while it is enforced. Add a range, or turn enforcement off first.

  - `details: BetaIPAllowlistCannotRemoveLastRangeErrorDetails`

    - `error_code: "ip_allowlist_cannot_remove_last_range"`

### ip_allowlist_duplicate_range

HTTP status 400

- `error_code: "ip_allowlist_duplicate_range"`

  Two elements of `ip_ranges` are the same network.

  - `details: BetaIPAllowlistDuplicateRangeErrorDetails`

    - `error_code: "ip_allowlist_duplicate_range"`

    - `ip_range: string`

      The network, normalized.

### ip_allowlist_range_too_broad

HTTP status 400

- `error_code: "ip_allowlist_range_too_broad"`

  A range the request adds is broader than the API accepts (`/8` in IPv4 or `/32` in IPv6).

  - `details: BetaIPAllowlistRangeTooBroadErrorDetails`

    - `error_code: "ip_allowlist_range_too_broad"`

    - `ip_range: string`

      The range, normalized.

    - `min_prefix_length: number`

      The shortest prefix length accepted for the range's IP version.

### ip_allowlist_too_many_changes

HTTP status 400

- `error_code: "ip_allowlist_too_many_changes"`

  The request adds and removes more ranges in total than one request allows. Make the change over several requests.

  - `details: BetaIPAllowlistTooManyChangesErrorDetails`

    - `added: number`

      The number of ranges the request adds.

    - `error_code: "ip_allowlist_too_many_changes"`

    - `max_changes: number`

      The maximum number of changes one request can make.

    - `removed: number`

      The number of ranges the request removes.

### ip_allowlist_too_many_ranges

HTTP status 400

- `error_code: "ip_allowlist_too_many_ranges"`

  The list would grow past the maximum number of ranges it can hold.

  - `details: BetaIPAllowlistTooManyRangesErrorDetails`

    - `error_code: "ip_allowlist_too_many_ranges"`

    - `max_ranges: number`

      The maximum number of ranges the list can hold.

### ip_allowlist_would_lock_out

HTTP status 400

- `error_code: "ip_allowlist_would_lock_out"`

  The list is enforced, and the new list leaves out the address the request came from.

  - `details: BetaIPAllowlistWouldLockOutErrorDetails`

    - `current_ip: string`

      The address the request came from.

    - `error_code: "ip_allowlist_would_lock_out"`

### ip_allowlist_changes_disabled

HTTP status 403

- `error_code: "ip_allowlist_changes_disabled"`

  Anthropic sets this organization's IP allowlist, so only Anthropic support can change it.

  - `details: BetaIPAllowlistChangesDisabledErrorDetails`

    - `error_code: "ip_allowlist_changes_disabled"`

### ip_allowlist_busy

HTTP status 409

- `error_code: "ip_allowlist_busy"`

  Other changes to the organization were in progress, so nothing was saved. Repeat the request.

  - `details: BetaIPAllowlistBusyErrorDetails`

    - `error_code: "ip_allowlist_busy"`

### ip_allowlist_version_mismatch

HTTP status 409

- `error_code: "ip_allowlist_version_mismatch"`

  The list has changed since `ip_ranges_version` was read, so nothing was saved. Read the list again.

  - `details: BetaIPAllowlistVersionMismatchErrorDetails`

    - `error_code: "ip_allowlist_version_mismatch"`
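
Several of these `details` objects carry extra fields that a client can use in its own messages. A minimal sketch, assuming `details` is the parsed `error.details` object; the helper name `explain_error`, the message wording, and the sample numbers are hypothetical.

```python
import math


def explain_error(details: dict) -> str:
    """Hypothetical helper: turn a details object into a short message."""
    code = details["error_code"]
    if code == "ip_allowlist_duplicate_range":
        return f"{details['ip_range']} is listed more than once"
    if code == "ip_allowlist_range_too_broad":
        return f"{details['ip_range']} is broader than /{details['min_prefix_length']}"
    if code == "ip_allowlist_too_many_changes":
        total = details["added"] + details["removed"]
        # Lower bound on the number of requests needed for this many changes.
        requests = math.ceil(total / details["max_changes"])
        return f"{total} changes need at least {requests} requests"
    if code == "ip_allowlist_too_many_ranges":
        return f"the list cannot grow past {details['max_ranges']} ranges"
    if code == "ip_allowlist_would_lock_out":
        return f"the new list leaves out {details['current_ip']}"
    return code  # Fall back to the bare code for any other error.


sample = {  # Illustrative values for added and removed.
    "error_code": "ip_allowlist_too_many_changes",
    "added": 500,
    "removed": 100,
    "max_changes": 450,
}
print(explain_error(sample))  # prints 600 changes need at least 2 requests
```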