---
title: Issuers
url: https://platform.claude.com/docs/en/api/beta/organization/federation/issuers
---

# Issuers

## Create Federation Issuer

**POST** `/v1/organizations/federation_issuers`

**Requires an OAuth access token with the `org:admin` scope**, from `ant auth login --scope org:admin` or a workload identity federation rule; Admin API keys are not accepted. See [Manage WIF with the Admin API](https://platform.claude.com/docs/en/manage-claude/wif-admin-api?sdk=http).

Register an OIDC issuer that Anthropic will trust for workload identity
federation in your organization.

The `jwks` field controls how the issuer's signing keys are obtained. It
takes one of three shapes, selected by `type`:

- `discovery`: resolve keys through OIDC discovery.
- `explicit_url`: fetch keys from a fixed JWKS URL.
- `inline`: provide a static key set.

When `jwks.type` is `discovery` and no `discovery_base` is set, the issuer
URL must be publicly reachable over HTTPS so Anthropic can fetch the
discovery document. In `explicit_url` and `inline` modes, the issuer URL is
only matched against the JWT's `iss` claim and is not fetched.
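
As a minimal sketch, the three shapes might look like the request bodies here. The `create_issuer` helper, the `ACCESS_TOKEN` variable, the `example-idp` name, the `idp.example.com` URLs, and the JWK values are hypothetical placeholders.

```bash
# Hypothetical helper: POST one JSON body to the create endpoint.
# ACCESS_TOKEN (assumed name) holds an OAuth access token with org:admin.
create_issuer() {
  curl -sS https://api.anthropic.com/v1/organizations/federation_issuers \
    -H 'Content-Type: application/json' \
    -H 'anthropic-version: 2026-10-21' \
    -H "Authorization: Bearer $ACCESS_TOKEN" \
    -d "$1"
}

# discovery: with no discovery_base, issuer_url must be reachable over HTTPS.
discovery_body='{
  "issuer_url": "https://idp.example.com",
  "name": "example-idp",
  "jwks": {"type": "discovery"}
}'

# explicit_url: keys come from jwks.url; issuer_url is only matched to iss.
explicit_body='{
  "issuer_url": "https://idp.example.com",
  "name": "example-idp",
  "jwks": {"type": "explicit_url", "url": "https://idp.example.com/keys.json"}
}'

# inline: no network fetch. The JWK is a placeholder, not a usable key.
inline_body='{
  "issuer_url": "https://idp.example.com",
  "name": "example-idp",
  "jwks": {
    "type": "inline",
    "keys": [{"kty": "RSA", "kid": "key-1", "n": "REPLACE_ME", "e": "AQAB"}]
  }
}'
```

The bodies are alternatives that share one `name`, so send only one, for example `create_issuer "$explicit_body"`.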

### Headers

- `"anthropic-version": optional string`

  The version of the Claude API you want to use.

  Read more about [versioning and our version history](https://platform.claude.com/docs/en/api/versioning?sdk=http).

- `"anthropic-beta": optional array of AnthropicBeta`

  Optional header to specify the beta version(s) you want to use.

  - `string`

  - `"computer-use-2024-10-22"`

  - `"computer-use-2025-01-24"`

  - `"output-128k-2025-02-19"`

  - `"mcp-client-2025-04-04"`

  - `"mcp-client-2025-11-20"`

  - `"dev-full-thinking-2025-05-14"`

  - `"interleaved-thinking-2025-05-14"`

  - `"code-execution-2025-05-22"`

  - `"context-1m-2025-08-07"`

  - `"context-management-2025-06-27"`

  - `"model-context-window-exceeded-2025-08-26"`

  - `"fast-mode-2026-02-01"`

  - `"output-300k-2026-03-24"`

  - `"user-profiles-2026-03-24"`

  - `"user-profiles-2026-08-18"`

  - `"user-profiles-2026-09-04"`

  - `"advisor-tool-2026-03-01"`

  - `"managed-agents-2026-04-01"`

  - `"dreaming-2026-04-21"`

  - `"thinking-token-count-2026-05-13"`

  - `"server-side-fallback-2026-06-01"`

  - `"server-side-fallback-2026-07-01"`

  - `"fallback-credit-2026-06-01"`

  - `"fallback-credit-2026-07-01"`

  - `"agent-memory-2026-07-22"`

  - `"mid-conversation-tool-changes-2026-07-01"`

  - `"compact-2026-01-12"`

  - `"computer-use-2025-11-24"`

  - `"mcp-tunnels-2026-06-22"`

  - `"structured-outputs-2025-11-13"`

  - `"task-budgets-2026-03-13"`

  - `"thinking-display-updates-2026-08-18"`

  - `"mid-conversation-output-config-2026-07-01"`

  - `"thinking-binding-controls-2026-08-01"`

  - `"mid-conversation-system-clear-at-2026-08-21"`

  - `"compact-2026-09-04"`

  - `"inline-tools-2026-09-15"`

  - `"mcp-client-2026-09-15"`

  - `"ce-plugins-2026-09-01"`

  - `"spend-limit-reads-2026-09-26"`

  - `"telemetry-destinations-2026-08-11"`

  - `"webhooks-2026-10-07"`

  - `"admin-user-sign-out-2026-10-08"`

  - `"message-threads-2026-08-12"`

  - `"analytics-usage-cost-2026-08-24"`

  - `"experimental-claude-tag-2026-10-21"`

  - `"admin-ip-allowlist-2026-10-22"`

  - `"ce-claude-code-managed-settings-2026-10-06"`

  - `"ce-connectors-2026-09-16"`

  - `"ce-project-tags-2026-10-09"`

  - `"efs-2026-10-01"`

  - `"google-managed-data-controls-2026-09-01"`

  - `"mcp-client-2026-11-21"`

  - `"platform-efs-attestation-2026-11-05"`

  - `"resumption-2026-10-08"`

  - `"thinking-display-titles-2026-12-01"`

  - `"user-profiles-billing-2026-10-01"`

### Body parameters

- `issuer_url: string`

  The `iss` claim value to match against.

  minLength: 1

- `name: string`

  Slug identifier (lowercase, digits, hyphens). Unique within the organization; a duplicate name returns 409.

  minLength: 1, maxLength: 255

- `check_jti: optional boolean or null`

  Whether the jwt-bearer exchange enforces single use of each `jti` value (replay protection) for tokens from this issuer. Defaults to true. Applies only to assertions carrying a `jti` claim; tokens without one are accepted without single-use enforcement.

- `jwks: optional BetaJWKSDiscovery or BetaJWKSExplicitURL or BetaJWKSInline`

  How signing keys are obtained. Defaults to OIDC discovery.

  - `BetaJWKSDiscovery object`

    JWKS via the issuer's OIDC discovery document.

    - `type: "discovery"`

    - `ca_cert_pem: optional string or null`

      Optional custom CA (PEM) for TLS verification of the JWKS fetch.

      maxLength: 8192

    - `discovery_base: optional string or null`

      Set when the discovery URL differs from `issuer_url`.

  - `BetaJWKSExplicitURL object`

    JWKS fetched from a fixed endpoint.

    - `type: "explicit_url"`

    - `url: string`

      JWKS endpoint.

      minLength: 1

    - `ca_cert_pem: optional string or null`

      Optional custom CA (PEM) for TLS verification of the JWKS fetch.

      maxLength: 8192

  - `BetaJWKSInline object`

    JWKS supplied directly; no network fetch.

    - `type: "inline"`

    - `keys: array of map[unknown]`

      Inline JWK objects.

      minItems: 1

- `max_jwt_lifetime_seconds: optional number or null`

  Maximum allowed iat→exp spread for assertions from this issuer (1-176400 seconds, i.e. up to 49h). Defaults to 3600 (1h). Assertions must carry both `iat` and `exp`; a missing `iat` is rejected.

  minimum: 1, maximum: 176400
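
The `name` and `max_jwt_lifetime_seconds` constraints can be approximated locally before calling the API. This is a sketch, not the server's validation: `valid_name` and `lifetime_ok` are hypothetical helpers, and treating the lifetime limit as inclusive is an assumption.

```bash
# Hypothetical helper: lowercase letters, digits, and hyphens, 1 to 255 chars.
# It cannot check uniqueness; a duplicate name still returns 409.
valid_name() {
  printf '%s\n' "$1" | LC_ALL=C grep -Eqx '[a-z0-9-]{1,255}'
}

# Hypothetical helper: lifetime_ok IAT EXP [MAX_SECONDS]
# Fails if either claim is missing or exp minus iat exceeds the limit.
# Assumption: a lifetime exactly equal to the limit is allowed.
lifetime_ok() {
  [ -n "$1" ] && [ -n "$2" ] || return 1
  [ $(( $2 - $1 )) -le "${3:-3600}" ]
}

# A 2-hour token (7200 seconds) exceeds the 3600-second default.
lifetime_ok 1700000000 1700007200 || echo "raise max_jwt_lifetime_seconds"
```

If your identity provider issues tokens that live longer than one hour, set `max_jwt_lifetime_seconds` to at least that lifetime.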

### Returns

- `BetaFederationIssuer object`

  Registered external OIDC identity provider.

  Records an external IdP the organization trusts for the RFC 7523
  jwt-bearer grant. The `issuer_url` must match the JWT `iss` claim exactly.

  - `type: "federation_issuer"`

    default: federation_issuer

  - `id: string`

    Tagged ID of the federation issuer.

  - `archived_at: string or null`

    If set, all rules referencing this issuer reject token exchange.

    format: date-time

  - `archived_by_actor_id: string or null`

    Tagged ID (`user_`/`svac_`) of the actor that archived this issuer.

  - `check_jti: boolean`

    Whether the jwt-bearer exchange enforces single use of each `jti` value (replay protection) for tokens from this issuer. Applies only to assertions carrying a `jti` claim; tokens without one are accepted without single-use enforcement.

  - `created_at: string`

    When this issuer was created.

    format: date-time

  - `created_by_actor_id: string or null`

    Tagged ID (`user_`/`svac_`) of the actor that created this issuer.

  - `issuer_url: string`

    The `iss` claim value. Incoming JWTs must match exactly.

  - `jwks: BetaJWKSDiscovery or BetaJWKSExplicitURL or BetaJWKSInline`

    How signing keys are obtained for signature verification.

    - `BetaJWKSDiscovery object`

      JWKS via the issuer's OIDC discovery document.

      - `type: "discovery"`

      - `ca_cert_pem: optional string or null`

        Optional custom CA (PEM) for TLS verification of the JWKS fetch.

        maxLength: 8192

      - `discovery_base: optional string or null`

        Set when the discovery URL differs from `issuer_url`.

    - `BetaJWKSExplicitURL object`

      JWKS fetched from a fixed endpoint.

      - `type: "explicit_url"`

      - `url: string`

        JWKS endpoint.

        minLength: 1

      - `ca_cert_pem: optional string or null`

        Optional custom CA (PEM) for TLS verification of the JWKS fetch.

        maxLength: 8192

    - `BetaJWKSInline object`

      JWKS supplied directly; no network fetch.

      - `type: "inline"`

      - `keys: array of map[unknown]`

        Inline JWK objects.

        minItems: 1

  - `jwks_polling_disabled_at: string or null`

    If set, Anthropic's JWKS poller has paused polling for this issuer after repeated fetch failures. Re-enable by sending `jwks_polling_disabled: false` via the issuer update endpoint (POST) once the upstream JWKS endpoint is fixed. You may need a Console session for this if the issuer backs a rule with any scope other than `workspace:developer` or `workspace:inference`. See [Permissions and constraints](https://platform.claude.com/docs/en/manage-claude/wif-admin-api?sdk=http#permissions-and-constraints).

    format: date-time

  - `max_jwt_lifetime_seconds: number`

    Maximum allowed iat→exp spread for assertions from this issuer (1-176400 seconds, i.e. up to 49h). Assertions must carry both `iat` and `exp`; a missing `iat` is rejected.

  - `name: string`

    Admin-chosen slug identifier.

  - `poll_status: BetaFederationIssuerPollStatus or null`

    Live state of Anthropic's JWKS polling for this issuer. Populated on both single-issuer retrieval and list responses, including archived issuers. Typically null for inline-key issuers (no polling), or when poll status is temporarily unavailable or polling has not started yet.

    - `consecutive_failures: number`

      Consecutive fetch failures since the last success.

    - `last_fetched_at: string or null`

      When the last successful fetch completed.

      format: date-time

    - `next_poll_at: string or null`

      When the next fetch is scheduled. Null if paused.

      format: date-time

  - `updated_at: string`

    When this issuer was last updated.

    format: date-time

  - `updated_by_actor_id: string or null`

    Tagged ID (`user_`/`svac_`) of the actor that last updated this issuer.
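
Because `issuer_url` must equal the `iss` claim exactly, it can help to compare the two using a sample token from your provider. This sketch assumes `jq` and a `base64` that accepts `-d`; `jwt_payload` and `iss_matches` are hypothetical helpers. It only decodes the payload and does not verify the signature.

```bash
# Hypothetical helper: print the JSON payload (second segment) of a JWT.
jwt_payload() {
  # Convert base64url characters to standard base64.
  segment=$(printf '%s' "$1" | cut -d. -f2 | tr '_-' '/+')
  # JWT segments omit padding, so restore it before decoding.
  case $(( ${#segment} % 4 )) in
    2) segment="$segment==" ;;
    3) segment="$segment=" ;;
  esac
  printf '%s' "$segment" | base64 -d
}

# Hypothetical helper: iss_matches JWT ISSUER_URL
# Succeeds only on an exact string match (assumes jq is installed).
iss_matches() {
  [ "$(jwt_payload "$1" | jq -r '.iss')" = "$2" ]
}
```

Under an exact comparison, a trailing slash is enough to cause a mismatch.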

### Errors

Any method can also return the general [HTTP errors](https://platform.claude.com/docs/en/api/errors?sdk=http).

Each code below is the value of `error.details.error_code` in the response body.

- `sandbox_egress_restricted` (HTTP status 403)

  The request came from a Claude sandbox with restricted network access, which is not allowed to make this request. Send it from outside the sandbox, or from a sandbox with unrestricted network access.
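
One way to act on a failed request is to branch on the HTTP status and `error.details.error_code`. In this sketch, `explain_error` is a hypothetical helper and `jq` is assumed to be installed.

```bash
# Hypothetical helper: explain_error HTTP_STATUS RESPONSE_BODY
explain_error() {
  # Empty when the body carries no error.details.error_code.
  code=$(printf '%s' "$2" | jq -r '.error.details.error_code // empty')
  case "$1:$code" in
    403:sandbox_egress_restricted)
      echo "resend from outside the sandbox or from an unrestricted one" ;;
    409:*)
      # A duplicate name returns 409.
      echo "name already in use" ;;
    *)
      echo "HTTP $1${code:+ ($code)}" ;;
  esac
}
```

With curl, `-w '%{http_code}'` prints the status and `-o FILE` saves the body, which supplies both arguments.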

### Example

```bash
curl https://api.anthropic.com/v1/organizations/federation_issuers \
    -H 'Content-Type: application/json' \
    -H 'anthropic-version: 2026-10-21' \
    -H "Authorization: Bearer $ANTHROPIC_API_KEY" \
    -d '{
          "issuer_url": "https://token.actions.githubusercontent.com",
          "name": "github-actions"
        }'
```

#### Response (200)

```json
{
  "id": "fdis_01SDCCSbTxrXDpWc1phhtcfK",
  "archived_at": "2019-12-27T18:11:19.117Z",
  "archived_by_actor_id": "archived_by_actor_id",
  "check_jti": true,
  "created_at": "2024-10-30T23:58:27.427722Z",
  "created_by_actor_id": "created_by_actor_id",
  "issuer_url": "https://token.actions.githubusercontent.com",
  "jwks": {
    "type": "discovery",
    "ca_cert_pem": "ca_cert_pem",
    "discovery_base": "discovery_base"
  },
  "jwks_polling_disabled_at": "2019-12-27T18:11:19.117Z",
  "max_jwt_lifetime_seconds": 0,
  "name": "github-actions",
  "poll_status": {
    "consecutive_failures": 0,
    "last_fetched_at": "2019-12-27T18:11:19.117Z",
    "next_poll_at": "2019-12-27T18:11:19.117Z"
  },
  "type": "federation_issuer",
  "updated_at": "2024-10-30T23:58:27.427722Z",
  "updated_by_actor_id": "updated_by_actor_id"
}
```

## List Federation Issuers

**GET** `/v1/organizations/federation_issuers`

**Requires an OAuth access token with the `org:admin` scope**, from `ant auth login --scope org:admin` or a workload identity federation rule; Admin API keys are not accepted. See [Manage WIF with the Admin API](https://platform.claude.com/docs/en/manage-claude/wif-admin-api?sdk=http).

List federation issuers in your organization.

Archived issuers are excluded unless `include_archived=true`.

### Query parameters

- `include_archived: optional boolean`

  Include archived resources. Defaults to false.

  default: false

- `limit: optional number`

  Number of results per page.

  default: 20, minimum: 1, maximum: 100

- `page: optional string`

  Opaque cursor from a previous response's `next_page`.

### Headers

- `"anthropic-version": optional string`

  The version of the Claude API you want to use.

  Read more about [versioning and our version history](https://platform.claude.com/docs/en/api/versioning?sdk=http).

- `"anthropic-beta": optional array of AnthropicBeta`

  Optional header to specify the beta version(s) you want to use.

  - `string`

  - `"computer-use-2024-10-22"`

  - `"computer-use-2025-01-24"`

  - `"output-128k-2025-02-19"`

  - `"mcp-client-2025-04-04"`

  - `"mcp-client-2025-11-20"`

  - `"dev-full-thinking-2025-05-14"`

  - `"interleaved-thinking-2025-05-14"`

  - `"code-execution-2025-05-22"`

  - `"context-1m-2025-08-07"`

  - `"context-management-2025-06-27"`

  - `"model-context-window-exceeded-2025-08-26"`

  - `"fast-mode-2026-02-01"`

  - `"output-300k-2026-03-24"`

  - `"user-profiles-2026-03-24"`

  - `"user-profiles-2026-08-18"`

  - `"user-profiles-2026-09-04"`

  - `"advisor-tool-2026-03-01"`

  - `"managed-agents-2026-04-01"`

  - `"dreaming-2026-04-21"`

  - `"thinking-token-count-2026-05-13"`

  - `"server-side-fallback-2026-06-01"`

  - `"server-side-fallback-2026-07-01"`

  - `"fallback-credit-2026-06-01"`

  - `"fallback-credit-2026-07-01"`

  - `"agent-memory-2026-07-22"`

  - `"mid-conversation-tool-changes-2026-07-01"`

  - `"compact-2026-01-12"`

  - `"computer-use-2025-11-24"`

  - `"mcp-tunnels-2026-06-22"`

  - `"structured-outputs-2025-11-13"`

  - `"task-budgets-2026-03-13"`

  - `"thinking-display-updates-2026-08-18"`

  - `"mid-conversation-output-config-2026-07-01"`

  - `"thinking-binding-controls-2026-08-01"`

  - `"mid-conversation-system-clear-at-2026-08-21"`

  - `"compact-2026-09-04"`

  - `"inline-tools-2026-09-15"`

  - `"mcp-client-2026-09-15"`

  - `"ce-plugins-2026-09-01"`

  - `"spend-limit-reads-2026-09-26"`

  - `"telemetry-destinations-2026-08-11"`

  - `"webhooks-2026-10-07"`

  - `"admin-user-sign-out-2026-10-08"`

  - `"message-threads-2026-08-12"`

  - `"analytics-usage-cost-2026-08-24"`

  - `"experimental-claude-tag-2026-10-21"`

  - `"admin-ip-allowlist-2026-10-22"`

  - `"ce-claude-code-managed-settings-2026-10-06"`

  - `"ce-connectors-2026-09-16"`

  - `"ce-project-tags-2026-10-09"`

  - `"efs-2026-10-01"`

  - `"google-managed-data-controls-2026-09-01"`

  - `"mcp-client-2026-11-21"`

  - `"platform-efs-attestation-2026-11-05"`

  - `"resumption-2026-10-08"`

  - `"thinking-display-titles-2026-12-01"`

  - `"user-profiles-billing-2026-10-01"`

### Returns

- `data: array of BetaFederationIssuer`

  - `type: "federation_issuer"`

    default: federation_issuer

  - `id: string`

    Tagged ID of the federation issuer.

  - `archived_at: string or null`

    If set, all rules referencing this issuer reject token exchange.

    format: date-time

  - `archived_by_actor_id: string or null`

    Tagged ID (`user_`/`svac_`) of the actor that archived this issuer.

  - `check_jti: boolean`

    Whether the jwt-bearer exchange enforces single use of each `jti` value (replay protection) for tokens from this issuer. Applies only to assertions carrying a `jti` claim; tokens without one are accepted without single-use enforcement.

  - `created_at: string`

    When this issuer was created.

    format: date-time

  - `created_by_actor_id: string or null`

    Tagged ID (`user_`/`svac_`) of the actor that created this issuer.

  - `issuer_url: string`

    The `iss` claim value. Incoming JWTs must match exactly.

  - `jwks: BetaJWKSDiscovery or BetaJWKSExplicitURL or BetaJWKSInline`

    How signing keys are obtained for signature verification.

    - `BetaJWKSDiscovery object`

      JWKS via the issuer's OIDC discovery document.

      - `type: "discovery"`

      - `ca_cert_pem: optional string or null`

        Optional custom CA (PEM) for TLS verification of the JWKS fetch.

        maxLength: 8192

      - `discovery_base: optional string or null`

        Set when the discovery URL differs from `issuer_url`.

    - `BetaJWKSExplicitURL object`

      JWKS fetched from a fixed endpoint.

      - `type: "explicit_url"`

      - `url: string`

        JWKS endpoint.

        minLength: 1

      - `ca_cert_pem: optional string or null`

        Optional custom CA (PEM) for TLS verification of the JWKS fetch.

        maxLength: 8192

    - `BetaJWKSInline object`

      JWKS supplied directly; no network fetch.

      - `type: "inline"`

      - `keys: array of map[unknown]`

        Inline JWK objects.

        minItems: 1

  - `jwks_polling_disabled_at: string or null`

    If set, Anthropic's JWKS poller has paused polling for this issuer after repeated fetch failures. Re-enable by sending `jwks_polling_disabled: false` via the issuer update endpoint (POST) once the upstream JWKS endpoint is fixed. You may need a Console session for this if the issuer backs a rule with any scope other than `workspace:developer` or `workspace:inference`. See [Permissions and constraints](https://platform.claude.com/docs/en/manage-claude/wif-admin-api?sdk=http#permissions-and-constraints).

    format: date-time

  - `max_jwt_lifetime_seconds: number`

    Maximum allowed iat→exp spread for assertions from this issuer (1-176400 seconds, i.e. up to 49h). Assertions must carry both `iat` and `exp`; a missing `iat` is rejected.

  - `name: string`

    Admin-chosen slug identifier.

  - `poll_status: BetaFederationIssuerPollStatus or null`

    Live state of Anthropic's JWKS polling for this issuer. Populated on both single-issuer retrieval and list responses, including archived issuers. Typically null for inline-key issuers (no polling), or when poll status is temporarily unavailable or polling has not started yet.

    - `consecutive_failures: number`

      Consecutive fetch failures since the last success.

    - `last_fetched_at: string or null`

      When the last successful fetch completed.

      format: date-time

    - `next_poll_at: string or null`

      When the next fetch is scheduled. Null if paused.

      format: date-time

  - `updated_at: string`

    When this issuer was last updated.

    format: date-time

  - `updated_by_actor_id: string or null`

    Tagged ID (`user_`/`svac_`) of the actor that last updated this issuer.

- `next_page: string or null`

  Opaque cursor for the next page, or null if no more results.
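
To read every issuer, pass each response's `next_page` back as the `page` query parameter until it is null. A minimal sketch, assuming `jq` is installed; `list_all_issuers` and `ACCESS_TOKEN` are hypothetical names.

```bash
# Hypothetical helper: print "id name" for every issuer, archived included.
# ACCESS_TOKEN (assumed name) holds an OAuth access token with org:admin.
list_all_issuers() {
  page=''
  while :; do
    # -G sends the --data-urlencode values as query parameters.
    # The page parameter is added only once a cursor is known.
    response=$(curl -sSf -G \
      https://api.anthropic.com/v1/organizations/federation_issuers \
      -H 'anthropic-version: 2026-10-21' \
      -H "Authorization: Bearer $ACCESS_TOKEN" \
      --data-urlencode 'limit=100' \
      --data-urlencode 'include_archived=true' \
      ${page:+--data-urlencode "page=$page"}) || return 1
    printf '%s' "$response" | jq -r '.data[] | "\(.id) \(.name)"'
    # A null next_page becomes an empty string and ends the loop.
    page=$(printf '%s' "$response" | jq -r '.next_page // empty')
    [ -n "$page" ] || break
  done
}
```

The cursor is opaque, so the loop URL-encodes it and passes it back unchanged.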

### Example

```bash
curl https://api.anthropic.com/v1/organizations/federation_issuers \
    -H 'anthropic-version: 2026-10-21' \
    -H "Authorization: Bearer $ANTHROPIC_API_KEY"
```

#### Response (200)

```json
{
  "data": [
    {
      "id": "fdis_01SDCCSbTxrXDpWc1phhtcfK",
      "archived_at": "2019-12-27T18:11:19.117Z",
      "archived_by_actor_id": "archived_by_actor_id",
      "check_jti": true,
      "created_at": "2024-10-30T23:58:27.427722Z",
      "created_by_actor_id": "created_by_actor_id",
      "issuer_url": "https://token.actions.githubusercontent.com",
      "jwks": {
        "type": "discovery",
        "ca_cert_pem": "ca_cert_pem",
        "discovery_base": "discovery_base"
      },
      "jwks_polling_disabled_at": "2019-12-27T18:11:19.117Z",
      "max_jwt_lifetime_seconds": 0,
      "name": "github-actions",
      "poll_status": {
        "consecutive_failures": 0,
        "last_fetched_at": "2019-12-27T18:11:19.117Z",
        "next_poll_at": "2019-12-27T18:11:19.117Z"
      },
      "type": "federation_issuer",
      "updated_at": "2024-10-30T23:58:27.427722Z",
      "updated_by_actor_id": "updated_by_actor_id"
    }
  ],
  "next_page": "next_page"
}
```

## Get Federation Issuer

**GET** `/v1/organizations/federation_issuers/{federation_issuer_id}`

**Requires an OAuth access token with the `org:admin` scope**, from `ant auth login --scope org:admin` or a workload identity federation rule; Admin API keys are not accepted. See [Manage WIF with the Admin API](https://platform.claude.com/docs/en/manage-claude/wif-admin-api?sdk=http).

Retrieve a federation issuer by its ID (`fdis_...`).

### Path parameters

- `federation_issuer_id: string`

  ID of the federation issuer.

### Headers

- `"anthropic-version": optional string`

  The version of the Claude API you want to use.

  Read more about [versioning and our version history](https://platform.claude.com/docs/en/api/versioning?sdk=http).

- `"anthropic-beta": optional array of AnthropicBeta`

  Optional header to specify the beta version(s) you want to use.

  - `string`

  - `"computer-use-2024-10-22"`

  - `"computer-use-2025-01-24"`

  - `"output-128k-2025-02-19"`

  - `"mcp-client-2025-04-04"`

  - `"mcp-client-2025-11-20"`

  - `"dev-full-thinking-2025-05-14"`

  - `"interleaved-thinking-2025-05-14"`

  - `"code-execution-2025-05-22"`

  - `"context-1m-2025-08-07"`

  - `"context-management-2025-06-27"`

  - `"model-context-window-exceeded-2025-08-26"`

  - `"fast-mode-2026-02-01"`

  - `"output-300k-2026-03-24"`

  - `"user-profiles-2026-03-24"`

  - `"user-profiles-2026-08-18"`

  - `"user-profiles-2026-09-04"`

  - `"advisor-tool-2026-03-01"`

  - `"managed-agents-2026-04-01"`

  - `"dreaming-2026-04-21"`

  - `"thinking-token-count-2026-05-13"`

  - `"server-side-fallback-2026-06-01"`

  - `"server-side-fallback-2026-07-01"`

  - `"fallback-credit-2026-06-01"`

  - `"fallback-credit-2026-07-01"`

  - `"agent-memory-2026-07-22"`

  - `"mid-conversation-tool-changes-2026-07-01"`

  - `"compact-2026-01-12"`

  - `"computer-use-2025-11-24"`

  - `"mcp-tunnels-2026-06-22"`

  - `"structured-outputs-2025-11-13"`

  - `"task-budgets-2026-03-13"`

  - `"thinking-display-updates-2026-08-18"`

  - `"mid-conversation-output-config-2026-07-01"`

  - `"thinking-binding-controls-2026-08-01"`

  - `"mid-conversation-system-clear-at-2026-08-21"`

  - `"compact-2026-09-04"`

  - `"inline-tools-2026-09-15"`

  - `"mcp-client-2026-09-15"`

  - `"ce-plugins-2026-09-01"`

  - `"spend-limit-reads-2026-09-26"`

  - `"telemetry-destinations-2026-08-11"`

  - `"webhooks-2026-10-07"`

  - `"admin-user-sign-out-2026-10-08"`

  - `"message-threads-2026-08-12"`

  - `"analytics-usage-cost-2026-08-24"`

  - `"experimental-claude-tag-2026-10-21"`

  - `"admin-ip-allowlist-2026-10-22"`

  - `"ce-claude-code-managed-settings-2026-10-06"`

  - `"ce-connectors-2026-09-16"`

  - `"ce-project-tags-2026-10-09"`

  - `"efs-2026-10-01"`

  - `"google-managed-data-controls-2026-09-01"`

  - `"mcp-client-2026-11-21"`

  - `"platform-efs-attestation-2026-11-05"`

  - `"resumption-2026-10-08"`

  - `"thinking-display-titles-2026-12-01"`

  - `"user-profiles-billing-2026-10-01"`

### Returns

- `BetaFederationIssuer object`

  Registered external OIDC identity provider.

  Records an external IdP the organization trusts for the RFC 7523
  jwt-bearer grant. The `issuer_url` must match the JWT `iss` claim exactly.

  - `type: "federation_issuer"`

    default: federation_issuer

  - `id: string`

    Tagged ID of the federation issuer.

  - `archived_at: string or null`

    If set, all rules referencing this issuer reject token exchange.

    format: date-time

  - `archived_by_actor_id: string or null`

    Tagged ID (`user_`/`svac_`) of the actor that archived this issuer.

  - `check_jti: boolean`

    Whether the jwt-bearer exchange enforces single use of each `jti` value (replay protection) for tokens from this issuer. Applies only to assertions carrying a `jti` claim; tokens without one are accepted without single-use enforcement.

  - `created_at: string`

    When this issuer was created.

    format: date-time

  - `created_by_actor_id: string or null`

    Tagged ID (`user_`/`svac_`) of the actor that created this issuer.

  - `issuer_url: string`

    The `iss` claim value. Incoming JWTs must match exactly.

  - `jwks: BetaJWKSDiscovery or BetaJWKSExplicitURL or BetaJWKSInline`

    How signing keys are obtained for signature verification.

    - `BetaJWKSDiscovery object`

      JWKS via the issuer's OIDC discovery document.

      - `type: "discovery"`

      - `ca_cert_pem: optional string or null`

        Optional custom CA (PEM) for TLS verification of the JWKS fetch.

        maxLength: 8192

      - `discovery_base: optional string or null`

        Set when the discovery URL differs from `issuer_url`.

    - `BetaJWKSExplicitURL object`

      JWKS fetched from a fixed endpoint.

      - `type: "explicit_url"`

      - `url: string`

        JWKS endpoint.

        minLength: 1

      - `ca_cert_pem: optional string or null`

        Optional custom CA (PEM) for TLS verification of the JWKS fetch.

        maxLength: 8192

    - `BetaJWKSInline object`

      JWKS supplied directly; no network fetch.

      - `type: "inline"`

      - `keys: array of map[unknown]`

        Inline JWK objects.

        minItems: 1

  - `jwks_polling_disabled_at: string or null`

    If set, Anthropic's JWKS poller has paused polling for this issuer after repeated fetch failures. Re-enable by sending `jwks_polling_disabled: false` via the issuer update endpoint (POST) once the upstream JWKS endpoint is fixed. You may need a Console session for this if the issuer backs a rule with any scope other than `workspace:developer` or `workspace:inference`. See [Permissions and constraints](https://platform.claude.com/docs/en/manage-claude/wif-admin-api?sdk=http#permissions-and-constraints).

    format: date-time

  - `max_jwt_lifetime_seconds: number`

    Maximum allowed iat→exp spread for assertions from this issuer (1-176400 seconds, i.e. up to 49h). Assertions must carry both `iat` and `exp`; a missing `iat` is rejected.

  - `name: string`

    Admin-chosen slug identifier.

  - `poll_status: BetaFederationIssuerPollStatus or null`

    Live state of Anthropic's JWKS polling for this issuer. Populated on both single-issuer retrieval and list responses, including archived issuers. Typically null for inline-key issuers (no polling), or when poll status is temporarily unavailable or polling has not started yet.

    - `consecutive_failures: number`

      Consecutive fetch failures since the last success.

    - `last_fetched_at: string or null`

      When the last successful fetch completed.

      format: date-time

    - `next_poll_at: string or null`

      When the next fetch is scheduled. Null if paused.

      format: date-time

  - `updated_at: string`

    When this issuer was last updated.

    format: date-time

  - `updated_by_actor_id: string or null`

    Tagged ID (`user_`/`svac_`) of the actor that last updated this issuer.
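
The `archived_at`, `jwks_polling_disabled_at`, and `poll_status` fields can be combined into a one-word health summary. In this sketch, `issuer_state`, its labels, and the order of its checks are illustrative assumptions rather than part of the API, and `jq` is assumed to be installed.

```bash
# Hypothetical helper: read one issuer object on stdin, print a state label.
# The labels and their precedence are assumptions, not API values.
issuer_state() {
  jq -r '
    # Rules referencing an archived issuer reject token exchange.
    if .archived_at != null then "archived"
    # Inline keys are not polled.
    elif .jwks.type == "inline" then "inline"
    # The poller paused after repeated fetch failures.
    elif .jwks_polling_disabled_at != null then "paused"
    # Status is unavailable or polling has not started yet.
    elif .poll_status == null then "unknown"
    elif .poll_status.consecutive_failures > 0 then "failing"
    else "polling"
    end'
}
```

Pipe the response of this endpoint into `issuer_state`. A null `poll_status` maps to `unknown` rather than a failure because it can be temporary.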

### Example

```bash
curl https://api.anthropic.com/v1/organizations/federation_issuers/$FEDERATION_ISSUER_ID \
    -H 'anthropic-version: 2026-10-21' \
    -H "Authorization: Bearer $ANTHROPIC_API_KEY"
```

#### Response (200)

```json
{
  "id": "fdis_01SDCCSbTxrXDpWc1phhtcfK",
  "archived_at": "2019-12-27T18:11:19.117Z",
  "archived_by_actor_id": "archived_by_actor_id",
  "check_jti": true,
  "created_at": "2024-10-30T23:58:27.427722Z",
  "created_by_actor_id": "created_by_actor_id",
  "issuer_url": "https://token.actions.githubusercontent.com",
  "jwks": {
    "type": "discovery",
    "ca_cert_pem": "ca_cert_pem",
    "discovery_base": "discovery_base"
  },
  "jwks_polling_disabled_at": "2019-12-27T18:11:19.117Z",
  "max_jwt_lifetime_seconds": 0,
  "name": "github-actions",
  "poll_status": {
    "consecutive_failures": 0,
    "last_fetched_at": "2019-12-27T18:11:19.117Z",
    "next_poll_at": "2019-12-27T18:11:19.117Z"
  },
  "type": "federation_issuer",
  "updated_at": "2024-10-30T23:58:27.427722Z",
  "updated_by_actor_id": "updated_by_actor_id"
}
```

## Update Federation Issuer

**POST** `/v1/organizations/federation_issuers/{federation_issuer_id}`

**Requires an OAuth access token with the `org:admin` scope**, from `ant auth login --scope org:admin` or a workload identity federation rule; Admin API keys are not accepted. See [Manage WIF with the Admin API](https://platform.claude.com/docs/en/manage-claude/wif-admin-api?sdk=http).

Partially update a federation issuer.

Setting `jwks` replaces the entire JWKS configuration. Updating an archived
issuer returns 400; create a new issuer instead.

To update an issuer that backs a rule with a scope other than
`workspace:developer` or `workspace:inference`, you may need a Console
session. See [Permissions and
constraints](https://platform.claude.com/docs/en/manage-claude/wif-admin-api?sdk=http#permissions-and-constraints).
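
Because `jwks` is replaced as a whole, any field you want to keep has to be sent again. This sketch switches an issuer to a new JWKS URL while carrying over its `ca_cert_pem`. It assumes `jq` is installed; `set_jwks_url` and `ACCESS_TOKEN` are hypothetical names.

```bash
# Hypothetical helper: set_jwks_url ISSUER_ID JWKS_URL
# ACCESS_TOKEN (assumed name) holds an OAuth access token with org:admin.
set_jwks_url() {
  endpoint="https://api.anthropic.com/v1/organizations/federation_issuers/$1"

  # Read the current issuer so existing JWKS fields can be reused.
  current=$(curl -sSf "$endpoint" \
    -H 'anthropic-version: 2026-10-21' \
    -H "Authorization: Bearer $ACCESS_TOKEN") || return 1

  # Build a complete jwks object; ca_cert_pem is null if none was set.
  body=$(printf '%s' "$current" | jq -c --arg url "$2" \
    '{jwks: {type: "explicit_url", url: $url, ca_cert_pem: .jwks.ca_cert_pem}}')

  curl -sSf "$endpoint" \
    -H 'Content-Type: application/json' \
    -H 'anthropic-version: 2026-10-21' \
    -H "Authorization: Bearer $ACCESS_TOKEN" \
    -d "$body"
}
```

The read and the write are separate requests, so a change to `jwks` made by someone else between them would be overwritten.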

### Path parameters

- `federation_issuer_id: string`

  ID of the federation issuer to update.

### Headers

- `"anthropic-version": optional string`

  The version of the Claude API you want to use.

  Read more about [versioning and our version history](https://platform.claude.com/docs/en/api/versioning?sdk=http).

- `"anthropic-beta": optional array of AnthropicBeta`

  Optional header to specify the beta version(s) you want to use.

  - `string`

  - `"computer-use-2024-10-22"`

  - `"computer-use-2025-01-24"`

  - `"output-128k-2025-02-19"`

  - `"mcp-client-2025-04-04"`

  - `"mcp-client-2025-11-20"`

  - `"dev-full-thinking-2025-05-14"`

  - `"interleaved-thinking-2025-05-14"`

  - `"code-execution-2025-05-22"`

  - `"context-1m-2025-08-07"`

  - `"context-management-2025-06-27"`

  - `"model-context-window-exceeded-2025-08-26"`

  - `"fast-mode-2026-02-01"`

  - `"output-300k-2026-03-24"`

  - `"user-profiles-2026-03-24"`

  - `"user-profiles-2026-08-18"`

  - `"user-profiles-2026-09-04"`

  - `"advisor-tool-2026-03-01"`

  - `"managed-agents-2026-04-01"`

  - `"dreaming-2026-04-21"`

  - `"thinking-token-count-2026-05-13"`

  - `"server-side-fallback-2026-06-01"`

  - `"server-side-fallback-2026-07-01"`

  - `"fallback-credit-2026-06-01"`

  - `"fallback-credit-2026-07-01"`

  - `"agent-memory-2026-07-22"`

  - `"mid-conversation-tool-changes-2026-07-01"`

  - `"compact-2026-01-12"`

  - `"computer-use-2025-11-24"`

  - `"mcp-tunnels-2026-06-22"`

  - `"structured-outputs-2025-11-13"`

  - `"task-budgets-2026-03-13"`

  - `"thinking-display-updates-2026-08-18"`

  - `"mid-conversation-output-config-2026-07-01"`

  - `"thinking-binding-controls-2026-08-01"`

  - `"mid-conversation-system-clear-at-2026-08-21"`

  - `"compact-2026-09-04"`

  - `"inline-tools-2026-09-15"`

  - `"mcp-client-2026-09-15"`

  - `"ce-plugins-2026-09-01"`

  - `"spend-limit-reads-2026-09-26"`

  - `"telemetry-destinations-2026-08-11"`

  - `"webhooks-2026-10-07"`

  - `"admin-user-sign-out-2026-10-08"`

  - `"message-threads-2026-08-12"`

  - `"analytics-usage-cost-2026-08-24"`

  - `"experimental-claude-tag-2026-10-21"`

  - `"admin-ip-allowlist-2026-10-22"`

  - `"ce-claude-code-managed-settings-2026-10-06"`

  - `"ce-connectors-2026-09-16"`

  - `"ce-project-tags-2026-10-09"`

  - `"efs-2026-10-01"`

  - `"google-managed-data-controls-2026-09-01"`

  - `"mcp-client-2026-11-21"`

  - `"platform-efs-attestation-2026-11-05"`

  - `"resumption-2026-10-08"`

  - `"thinking-display-titles-2026-12-01"`

  - `"user-profiles-billing-2026-10-01"`

### Body parameters

- `check_jti: optional boolean or null`

  Whether the jwt-bearer exchange enforces single use of each `jti` value (replay protection) for tokens from this issuer. Applies only to assertions carrying a `jti` claim; tokens without one are accepted without single-use enforcement.

- `issuer_url: optional string or null`

  Replaces the `iss` claim value to match against. For discovery-mode issuers without a `discovery_base`, Anthropic also uses this URL to fetch the OIDC discovery document and signing keys, so changing it repoints the JWKS source. Changing the issuer URL to a well-known shared platform is rejected while any live rule under this issuer would leave tenant identity unconstrained.

  minLength: 1

- `jwks: optional BetaJWKSDiscovery or BetaJWKSExplicitURL or BetaJWKSInline or null`

  Replaces the entire JWKS configuration.

  - `BetaJWKSDiscovery object`

    JWKS via the issuer's OIDC discovery document.

    - `type: "discovery"`

    - `ca_cert_pem: optional string or null`

      Optional custom CA (PEM) for TLS verification of the JWKS fetch.

      maxLength: 8192

    - `discovery_base: optional string or null`

      Set when the discovery URL differs from `issuer_url`.

  - `BetaJWKSExplicitURL object`

    JWKS fetched from a fixed endpoint.

    - `type: "explicit_url"`

    - `url: string`

      JWKS endpoint.

      minLength: 1

    - `ca_cert_pem: optional string or null`

      Optional custom CA (PEM) for TLS verification of the JWKS fetch.

      maxLength: 8192

  - `BetaJWKSInline object`

    JWKS supplied directly; no network fetch.

    - `type: "inline"`

    - `keys: array of map[unknown]`

      Inline JWK objects.

      minItems: 1

- `jwks_polling_disabled: optional boolean or null`

  Send `false` to re-enable polling after the system has paused it. Polling can only be paused automatically, so sending `true` is rejected.

- `max_jwt_lifetime_seconds: optional number or null`

  Maximum allowed iat→exp spread for assertions from this issuer (1-176400 seconds, i.e. up to 49h). Assertions must carry both `iat` and `exp`; a missing `iat` is rejected.

  minimum: 1, maximum: 176400

- `name: optional string or null`

  Replaces the slug identifier (lowercase letters, digits, and hyphens). Must be unique within the organization; a duplicate name returns 409.

  minLength: 1, maxLength: 255
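
The constraints on `name` and `max_jwt_lifetime_seconds` can be checked locally before sending an update. The following is a minimal sketch: the helpers `valid_issuer_name` and `update_issuer` are hypothetical, the variable `ANTHROPIC_AUTH_TOKEN` holds an `org:admin` OAuth access token, and it assumes that fields omitted from the body are left unchanged.

```bash
# Hypothetical helper: succeeds if $1 is 1 to 255 characters made up of
# lowercase letters, digits, and hyphens.
valid_issuer_name() {
  case "$1" in
    '' | *[!abcdefghijklmnopqrstuvwxyz0123456789-]*) return 1 ;;
  esac
  [ "${#1}" -le 255 ]
}

# Hypothetical helper. Usage: update_issuer ISSUER_ID NAME MAX_LIFETIME_SECONDS
# Assumes ANTHROPIC_AUTH_TOKEN holds an OAuth access token
# and that omitted body fields keep their current values.
update_issuer() {
  if ! valid_issuer_name "$2"; then
    echo "invalid name: $2" >&2
    return 1
  fi
  if ! { [ "$3" -ge 1 ] && [ "$3" -le 176400 ]; }; then
    echo "lifetime out of range: $3" >&2
    return 1
  fi
  # -d makes curl send a POST request.
  curl -sS "https://api.anthropic.com/v1/organizations/federation_issuers/$1" \
    -H 'Content-Type: application/json' \
    -H 'anthropic-version: 2026-10-21' \
    -H "Authorization: Bearer $ANTHROPIC_AUTH_TOKEN" \
    -d "{\"name\": \"$2\", \"max_jwt_lifetime_seconds\": $3}"
}
```

For example, `update_issuer "$FEDERATION_ISSUER_ID" github-actions 3600` would request a one-hour limit. Uniqueness of the name cannot be checked locally, so a duplicate still returns 409.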

### Returns

- `BetaFederationIssuer object`

  Registered external OIDC identity provider.

  Records an external IdP the organization trusts for the RFC 7523
  jwt-bearer grant. The `issuer_url` must match the JWT `iss` claim exactly.

  - `type: "federation_issuer"`

    default: federation_issuer

  - `id: string`

    Tagged ID of the federation issuer.

  - `archived_at: string or null`

    If set, all rules referencing this issuer reject token exchange.

    format: date-time

  - `archived_by_actor_id: string or null`

    Tagged ID (`user_`/`svac_`) of the actor that archived this issuer.

  - `check_jti: boolean`

    Whether the jwt-bearer exchange enforces JTI single-use (replay protection) for tokens from this issuer. Applies only to assertions carrying a `jti` claim; tokens without one are accepted without single-use enforcement.

  - `created_at: string`

    When this issuer was created.

    format: date-time

  - `created_by_actor_id: string or null`

    Tagged ID (`user_`/`svac_`) of the actor that created this issuer.

  - `issuer_url: string`

    The expected `iss` claim value. The `iss` claim of an incoming JWT must match it exactly.

  - `jwks: BetaJWKSDiscovery or BetaJWKSExplicitURL or BetaJWKSInline`

    How signing keys are obtained for signature verification.

    - `BetaJWKSDiscovery object`

      JWKS via the issuer's OIDC discovery document.

      - `type: "discovery"`

      - `ca_cert_pem: optional string or null`

        Optional custom CA (PEM) for TLS verification of the JWKS fetch.

        maxLength: 8192

      - `discovery_base: optional string or null`

        Set when the discovery URL differs from `issuer_url`.

    - `BetaJWKSExplicitURL object`

      JWKS fetched from a fixed endpoint.

      - `type: "explicit_url"`

      - `url: string`

        JWKS endpoint.

        minLength: 1

      - `ca_cert_pem: optional string or null`

        Optional custom CA (PEM) for TLS verification of the JWKS fetch.

        maxLength: 8192

    - `BetaJWKSInline object`

      JWKS supplied directly; no network fetch.

      - `type: "inline"`

      - `keys: array of map[unknown]`

        Inline JWK objects.

        minItems: 1

  - `jwks_polling_disabled_at: string or null`

    If set, Anthropic's JWKS poller has paused polling for this issuer after repeated fetch failures. Once the upstream JWKS endpoint is fixed, re-enable polling by sending `jwks_polling_disabled: false` to the issuer update endpoint (POST). You may need a Console session for this if the issuer backs a rule with any scope other than `workspace:developer` or `workspace:inference`. See [Permissions and constraints](https://platform.claude.com/docs/en/manage-claude/wif-admin-api?sdk=http#permissions-and-constraints).

    format: date-time

  - `max_jwt_lifetime_seconds: number`

    Maximum allowed iat→exp spread for assertions from this issuer (1-176400 seconds, i.e. up to 49h). Assertions must carry both `iat` and `exp`; a missing `iat` is rejected.

  - `name: string`

    Admin-chosen slug identifier.

  - `poll_status: BetaFederationIssuerPollStatus or null`

    Live state of Anthropic's JWKS polling for this issuer. Populated on both single-issuer retrieval and list responses, including for archived issuers. Typically `null` for inline-key issuers (which are not polled), when poll status is temporarily unavailable, or when polling has not started yet.

    - `consecutive_failures: number`

      Consecutive fetch failures since the last success.

    - `last_fetched_at: string or null`

      When the last successful fetch completed.

      format: date-time

    - `next_poll_at: string or null`

      When the next fetch is scheduled, or `null` if polling is paused.

      format: date-time

  - `updated_at: string`

    When this issuer was last updated.

    format: date-time

  - `updated_by_actor_id: string or null`

    Tagged ID (`user_`/`svac_`) of the actor that last updated this issuer.
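
The `max_jwt_lifetime_seconds` rule compares the difference between a token's `exp` and `iat` claims with the configured limit. This is a minimal local sketch of that comparison, not the server's implementation; the helper `lifetime_ok` is hypothetical, and treating the limit as inclusive is an assumption.

```bash
# Hypothetical helper. Usage: lifetime_ok IAT EXP MAX_SECONDS
# IAT and EXP are Unix timestamps taken from the JWT claims.
lifetime_ok() {
  # Both claims must be present.
  if [ -z "$1" ] || [ -z "$2" ]; then
    return 1
  fi
  # Assumption: a spread exactly equal to the limit is allowed.
  [ $(($2 - $1)) -le "$3" ]
}

lifetime_ok 1700000000 1700003600 3600 && echo accepted  # spread of 3600 s
lifetime_ok 1700000000 1700003601 3600 || echo rejected  # spread of 3601 s
lifetime_ok '' 1700003600 3600 || echo rejected          # missing iat
```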

### Errors

Any method can also return the general [HTTP errors](https://platform.claude.com/docs/en/api/errors?sdk=http).

Each code below is the value of `error.details.error_code` in the response body.

- `sandbox_egress_restricted` (HTTP status 403)

  The request came from a Claude sandbox with restricted network access, and such sandboxes are not allowed to make this request. Send it from outside the sandbox, or from a sandbox with unrestricted network access.
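
A client can tell this error apart from other 403 responses by inspecting the error code. The sketch below uses a hypothetical helper, `is_sandbox_egress_error`, and a hypothetical, abbreviated response body that contains only the `error.details.error_code` field.

```bash
# Hypothetical helper. Usage: is_sandbox_egress_error HTTP_STATUS BODY
# Succeeds only for a 403 whose body contains the matching error_code pair.
is_sandbox_egress_error() {
  [ "$1" = 403 ] || return 1
  printf '%s\n' "$2" |
    grep -Eq '"error_code"[[:space:]]*:[[:space:]]*"sandbox_egress_restricted"'
}

# Hypothetical, abbreviated body; real responses may carry more fields.
body='{"error": {"details": {"error_code": "sandbox_egress_restricted"}}}'

if is_sandbox_egress_error 403 "$body"; then
  echo "retry from outside the restricted sandbox"
fi
```

The `grep` match ignores nesting, so a production client should read the field with a JSON parser instead.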

### Example

```bash
curl https://api.anthropic.com/v1/organizations/federation_issuers/$FEDERATION_ISSUER_ID \
    -H 'Content-Type: application/json' \
    -H 'anthropic-version: 2026-10-21' \
    -H "Authorization: Bearer $ANTHROPIC_API_KEY" \
    -d '{}'
```

#### Response (200)

```json
{
  "id": "fdis_01SDCCSbTxrXDpWc1phhtcfK",
  "archived_at": "2019-12-27T18:11:19.117Z",
  "archived_by_actor_id": "archived_by_actor_id",
  "check_jti": true,
  "created_at": "2024-10-30T23:58:27.427722Z",
  "created_by_actor_id": "created_by_actor_id",
  "issuer_url": "https://token.actions.githubusercontent.com",
  "jwks": {
    "type": "discovery",
    "ca_cert_pem": "ca_cert_pem",
    "discovery_base": "discovery_base"
  },
  "jwks_polling_disabled_at": "2019-12-27T18:11:19.117Z",
  "max_jwt_lifetime_seconds": 0,
  "name": "github-actions",
  "poll_status": {
    "consecutive_failures": 0,
    "last_fetched_at": "2019-12-27T18:11:19.117Z",
    "next_poll_at": "2019-12-27T18:11:19.117Z"
  },
  "type": "federation_issuer",
  "updated_at": "2024-10-30T23:58:27.427722Z",
  "updated_by_actor_id": "updated_by_actor_id"
}
```
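
When `jwks_polling_disabled_at` is set, polling can be resumed through this same endpoint once the upstream JWKS endpoint is fixed. A minimal sketch follows; the helper `resume_jwks_polling` is hypothetical, and the variable `ANTHROPIC_AUTH_TOKEN` holds an `org:admin` OAuth access token.

```bash
# Hypothetical helper. Usage: resume_jwks_polling ISSUER_ID
# ANTHROPIC_AUTH_TOKEN holds an OAuth access token.
resume_jwks_polling() {
  # Only false is accepted for this field; true is rejected.
  curl -sS "https://api.anthropic.com/v1/organizations/federation_issuers/$1" \
    -H 'Content-Type: application/json' \
    -H 'anthropic-version: 2026-10-21' \
    -H "Authorization: Bearer $ANTHROPIC_AUTH_TOKEN" \
    -d '{"jwks_polling_disabled": false}'
}
```

Call it as `resume_jwks_polling "$FEDERATION_ISSUER_ID"`. Depending on the scopes of the rules this issuer backs, a Console session may be needed instead.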

## Archive Federation Issuer

**POST** `/v1/organizations/federation_issuers/{federation_issuer_id}/archive`

**Requires an OAuth access token with the `org:admin` scope**, from `ant auth login --scope org:admin` or a workload identity federation rule; Admin API keys are not accepted. See [Manage WIF with the Admin API](https://platform.claude.com/docs/en/manage-claude/wif-admin-api?sdk=http).

Archive a federation issuer.

Idempotent; re-archiving returns the issuer with its original
`archived_at`. Rejected with 400 if any live (non-archived) federation
rule still references the issuer; archive those rules first (a rule's
issuer cannot be changed), or recreate them against another issuer.
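
A script can branch on the HTTP status to handle both outcomes. This is a minimal sketch; the helper `archive_issuer` is hypothetical, and the variable `ANTHROPIC_AUTH_TOKEN` holds an `org:admin` OAuth access token. The request is rejected with 400 if a live rule still references the issuer, though a 400 may have other causes.

```bash
# Hypothetical helper. Usage: archive_issuer ISSUER_ID
# ANTHROPIC_AUTH_TOKEN holds an OAuth access token.
archive_issuer() {
  # Discard the body and keep only the HTTP status code.
  http_status=$(curl -sS -o /dev/null -w '%{http_code}' -X POST \
    "https://api.anthropic.com/v1/organizations/federation_issuers/$1/archive" \
    -H 'Content-Length: 0' \
    -H 'anthropic-version: 2026-10-21' \
    -H "Authorization: Bearer $ANTHROPIC_AUTH_TOKEN") || return 1

  case "$http_status" in
    200) echo "archived" ;;  # also covers an already-archived issuer
    400)
      # Returned if a live rule still references the issuer.
      echo "rejected: check for live federation rules" >&2
      return 1
      ;;
    *)
      echo "unexpected status: $http_status" >&2
      return 1
      ;;
  esac
}
```

Because the call is idempotent, retrying it after a network failure should be safe.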

### Path parameters

- `federation_issuer_id: string`

  ID of the federation issuer to archive.

### Headers

- `"anthropic-version": optional string`

  The version of the Claude API you want to use.

  Read more about [versioning and our version history](https://platform.claude.com/docs/en/api/versioning?sdk=http).

- `"anthropic-beta": optional array of AnthropicBeta`

  Optional header to specify the beta version(s) you want to use.

  - `string`

  - `"computer-use-2024-10-22"`

  - `"computer-use-2025-01-24"`

  - `"output-128k-2025-02-19"`

  - `"mcp-client-2025-04-04"`

  - `"mcp-client-2025-11-20"`

  - `"dev-full-thinking-2025-05-14"`

  - `"interleaved-thinking-2025-05-14"`

  - `"code-execution-2025-05-22"`

  - `"context-1m-2025-08-07"`

  - `"context-management-2025-06-27"`

  - `"model-context-window-exceeded-2025-08-26"`

  - `"fast-mode-2026-02-01"`

  - `"output-300k-2026-03-24"`

  - `"user-profiles-2026-03-24"`

  - `"user-profiles-2026-08-18"`

  - `"user-profiles-2026-09-04"`

  - `"advisor-tool-2026-03-01"`

  - `"managed-agents-2026-04-01"`

  - `"dreaming-2026-04-21"`

  - `"thinking-token-count-2026-05-13"`

  - `"server-side-fallback-2026-06-01"`

  - `"server-side-fallback-2026-07-01"`

  - `"fallback-credit-2026-06-01"`

  - `"fallback-credit-2026-07-01"`

  - `"agent-memory-2026-07-22"`

  - `"mid-conversation-tool-changes-2026-07-01"`

  - `"compact-2026-01-12"`

  - `"computer-use-2025-11-24"`

  - `"mcp-tunnels-2026-06-22"`

  - `"structured-outputs-2025-11-13"`

  - `"task-budgets-2026-03-13"`

  - `"thinking-display-updates-2026-08-18"`

  - `"mid-conversation-output-config-2026-07-01"`

  - `"thinking-binding-controls-2026-08-01"`

  - `"mid-conversation-system-clear-at-2026-08-21"`

  - `"compact-2026-09-04"`

  - `"inline-tools-2026-09-15"`

  - `"mcp-client-2026-09-15"`

  - `"ce-plugins-2026-09-01"`

  - `"spend-limit-reads-2026-09-26"`

  - `"telemetry-destinations-2026-08-11"`

  - `"webhooks-2026-10-07"`

  - `"admin-user-sign-out-2026-10-08"`

  - `"message-threads-2026-08-12"`

  - `"analytics-usage-cost-2026-08-24"`

  - `"experimental-claude-tag-2026-10-21"`

  - `"admin-ip-allowlist-2026-10-22"`

  - `"ce-claude-code-managed-settings-2026-10-06"`

  - `"ce-connectors-2026-09-16"`

  - `"ce-project-tags-2026-10-09"`

  - `"efs-2026-10-01"`

  - `"google-managed-data-controls-2026-09-01"`

  - `"mcp-client-2026-11-21"`

  - `"platform-efs-attestation-2026-11-05"`

  - `"resumption-2026-10-08"`

  - `"thinking-display-titles-2026-12-01"`

  - `"user-profiles-billing-2026-10-01"`

### Returns

- `BetaFederationIssuer object`

  Registered external OIDC identity provider.

  Records an external IdP the organization trusts for the RFC 7523
  jwt-bearer grant. The `issuer_url` must match the JWT `iss` claim exactly.

  - `type: "federation_issuer"`

    default: federation_issuer

  - `id: string`

    Tagged ID of the federation issuer.

  - `archived_at: string or null`

    If set, all rules referencing this issuer reject token exchange.

    format: date-time

  - `archived_by_actor_id: string or null`

    Tagged ID (`user_`/`svac_`) of the actor that archived this issuer.

  - `check_jti: boolean`

    Whether the jwt-bearer exchange enforces JTI single-use (replay protection) for tokens from this issuer. Applies only to assertions carrying a `jti` claim; tokens without one are accepted without single-use enforcement.

  - `created_at: string`

    When this issuer was created.

    format: date-time

  - `created_by_actor_id: string or null`

    Tagged ID (`user_`/`svac_`) of the actor that created this issuer.

  - `issuer_url: string`

    The expected `iss` claim value. The `iss` claim of an incoming JWT must match it exactly.

  - `jwks: BetaJWKSDiscovery or BetaJWKSExplicitURL or BetaJWKSInline`

    How signing keys are obtained for signature verification.

    - `BetaJWKSDiscovery object`

      JWKS via the issuer's OIDC discovery document.

      - `type: "discovery"`

      - `ca_cert_pem: optional string or null`

        Optional custom CA (PEM) for TLS verification of the JWKS fetch.

        maxLength: 8192

      - `discovery_base: optional string or null`

        Set when the discovery URL differs from `issuer_url`.

    - `BetaJWKSExplicitURL object`

      JWKS fetched from a fixed endpoint.

      - `type: "explicit_url"`

      - `url: string`

        JWKS endpoint.

        minLength: 1

      - `ca_cert_pem: optional string or null`

        Optional custom CA (PEM) for TLS verification of the JWKS fetch.

        maxLength: 8192

    - `BetaJWKSInline object`

      JWKS supplied directly; no network fetch.

      - `type: "inline"`

      - `keys: array of map[unknown]`

        Inline JWK objects.

        minItems: 1

  - `jwks_polling_disabled_at: string or null`

    If set, Anthropic's JWKS poller has paused polling for this issuer after repeated fetch failures. Once the upstream JWKS endpoint is fixed, re-enable polling by sending `jwks_polling_disabled: false` to the issuer update endpoint (POST). You may need a Console session for this if the issuer backs a rule with any scope other than `workspace:developer` or `workspace:inference`. See [Permissions and constraints](https://platform.claude.com/docs/en/manage-claude/wif-admin-api?sdk=http#permissions-and-constraints).

    format: date-time

  - `max_jwt_lifetime_seconds: number`

    Maximum allowed iat→exp spread for assertions from this issuer (1-176400 seconds, i.e. up to 49h). Assertions must carry both `iat` and `exp`; a missing `iat` is rejected.

  - `name: string`

    Admin-chosen slug identifier.

  - `poll_status: BetaFederationIssuerPollStatus or null`

    Live state of Anthropic's JWKS polling for this issuer. Populated on both single-issuer retrieval and list responses, including for archived issuers. Typically `null` for inline-key issuers (which are not polled), when poll status is temporarily unavailable, or when polling has not started yet.

    - `consecutive_failures: number`

      Consecutive fetch failures since the last success.

    - `last_fetched_at: string or null`

      When the last successful fetch completed.

      format: date-time

    - `next_poll_at: string or null`

      When the next fetch is scheduled, or `null` if polling is paused.

      format: date-time

  - `updated_at: string`

    When this issuer was last updated.

    format: date-time

  - `updated_by_actor_id: string or null`

    Tagged ID (`user_`/`svac_`) of the actor that last updated this issuer.

### Errors

Any method can also return the general [HTTP errors](https://platform.claude.com/docs/en/api/errors?sdk=http).

Each code below is the value of `error.details.error_code` in the response body.

- `sandbox_egress_restricted` (HTTP status 403)

  The request came from a Claude sandbox with restricted network access, and such sandboxes are not allowed to make this request. Send it from outside the sandbox, or from a sandbox with unrestricted network access.

### Example

```bash
curl https://api.anthropic.com/v1/organizations/federation_issuers/$FEDERATION_ISSUER_ID/archive \
    -X POST \
    -H 'Content-Length: 0' \
    -H 'anthropic-version: 2026-10-21' \
    -H "Authorization: Bearer $ANTHROPIC_API_KEY"
```

#### Response (200)

```json
{
  "id": "fdis_01SDCCSbTxrXDpWc1phhtcfK",
  "archived_at": "2019-12-27T18:11:19.117Z",
  "archived_by_actor_id": "archived_by_actor_id",
  "check_jti": true,
  "created_at": "2024-10-30T23:58:27.427722Z",
  "created_by_actor_id": "created_by_actor_id",
  "issuer_url": "https://token.actions.githubusercontent.com",
  "jwks": {
    "type": "discovery",
    "ca_cert_pem": "ca_cert_pem",
    "discovery_base": "discovery_base"
  },
  "jwks_polling_disabled_at": "2019-12-27T18:11:19.117Z",
  "max_jwt_lifetime_seconds": 0,
  "name": "github-actions",
  "poll_status": {
    "consecutive_failures": 0,
    "last_fetched_at": "2019-12-27T18:11:19.117Z",
    "next_poll_at": "2019-12-27T18:11:19.117Z"
  },
  "type": "federation_issuer",
  "updated_at": "2024-10-30T23:58:27.427722Z",
  "updated_by_actor_id": "updated_by_actor_id"
}
```

## Domain types

### Beta Federation Issuer

- `BetaFederationIssuer object`

  Registered external OIDC identity provider.

  Records an external IdP the organization trusts for the RFC 7523
  jwt-bearer grant. The `issuer_url` must match the JWT `iss` claim exactly.

  - `type: "federation_issuer"`

    default: federation_issuer

  - `id: string`

    Tagged ID of the federation issuer.

  - `archived_at: string or null`

    If set, all rules referencing this issuer reject token exchange.

    format: date-time

  - `archived_by_actor_id: string or null`

    Tagged ID (`user_`/`svac_`) of the actor that archived this issuer.

  - `check_jti: boolean`

    Whether the jwt-bearer exchange enforces JTI single-use (replay protection) for tokens from this issuer. Applies only to assertions carrying a `jti` claim; tokens without one are accepted without single-use enforcement.

  - `created_at: string`

    When this issuer was created.

    format: date-time

  - `created_by_actor_id: string or null`

    Tagged ID (`user_`/`svac_`) of the actor that created this issuer.

  - `issuer_url: string`

    The expected `iss` claim value. The `iss` claim of an incoming JWT must match it exactly.

  - `jwks: BetaJWKSDiscovery or BetaJWKSExplicitURL or BetaJWKSInline`

    How signing keys are obtained for signature verification.

    - `BetaJWKSDiscovery object`

      JWKS via the issuer's OIDC discovery document.

      - `type: "discovery"`

      - `ca_cert_pem: optional string or null`

        Optional custom CA (PEM) for TLS verification of the JWKS fetch.

        maxLength: 8192

      - `discovery_base: optional string or null`

        Set when the discovery URL differs from `issuer_url`.

    - `BetaJWKSExplicitURL object`

      JWKS fetched from a fixed endpoint.

      - `type: "explicit_url"`

      - `url: string`

        JWKS endpoint.

        minLength: 1

      - `ca_cert_pem: optional string or null`

        Optional custom CA (PEM) for TLS verification of the JWKS fetch.

        maxLength: 8192

    - `BetaJWKSInline object`

      JWKS supplied directly; no network fetch.

      - `type: "inline"`

      - `keys: array of map[unknown]`

        Inline JWK objects.

        minItems: 1

  - `jwks_polling_disabled_at: string or null`

    If set, Anthropic's JWKS poller has paused polling for this issuer after repeated fetch failures. Once the upstream JWKS endpoint is fixed, re-enable polling by sending `jwks_polling_disabled: false` to the issuer update endpoint (POST). You may need a Console session for this if the issuer backs a rule with any scope other than `workspace:developer` or `workspace:inference`. See [Permissions and constraints](https://platform.claude.com/docs/en/manage-claude/wif-admin-api?sdk=http#permissions-and-constraints).

    format: date-time

  - `max_jwt_lifetime_seconds: number`

    Maximum allowed iat→exp spread for assertions from this issuer (1-176400 seconds, i.e. up to 49h). Assertions must carry both `iat` and `exp`; a missing `iat` is rejected.

  - `name: string`

    Admin-chosen slug identifier.

  - `poll_status: BetaFederationIssuerPollStatus or null`

    Live state of Anthropic's JWKS polling for this issuer. Populated on both single-issuer retrieval and list responses, including for archived issuers. Typically `null` for inline-key issuers (which are not polled), when poll status is temporarily unavailable, or when polling has not started yet.

    - `consecutive_failures: number`

      Consecutive fetch failures since the last success.

    - `last_fetched_at: string or null`

      When the last successful fetch completed.

      format: date-time

    - `next_poll_at: string or null`

      When the next fetch is scheduled, or `null` if polling is paused.

      format: date-time

  - `updated_at: string`

    When this issuer was last updated.

    format: date-time

  - `updated_by_actor_id: string or null`

    Tagged ID (`user_`/`svac_`) of the actor that last updated this issuer.
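
The effect of `issuer_url` and `check_jti` on an incoming assertion can be sketched as an exact string comparison followed by a seen-ID lookup. This is a local illustration, not the server's implementation: the helper `accept_assertion`, the in-memory `seen_jti` list, and the sample `jti` values are hypothetical, signature verification is omitted, and `jti` values are assumed to contain no spaces.

```bash
# Hypothetical in-memory store of used jti values, space-delimited.
seen_jti=" "

# Hypothetical helper. Usage: accept_assertion ISSUER_URL CHECK_JTI ISS [JTI]
accept_assertion() {
  # The iss claim must equal issuer_url exactly.
  [ "$3" = "$1" ] || return 1
  jti=${4:-}
  # Single use is enforced only when check_jti is true and a jti is present.
  if [ "$2" = true ] && [ -n "$jti" ]; then
    case "$seen_jti" in
      *" $jti "*) return 1 ;;  # this jti was already used
    esac
    seen_jti="$seen_jti$jti "
  fi
  return 0
}

issuer="https://token.actions.githubusercontent.com"
accept_assertion "$issuer" true "$issuer" id-1 && echo "first use accepted"
accept_assertion "$issuer" true "$issuer" id-1 || echo "replay rejected"
accept_assertion "$issuer" true "$issuer/" id-2 || echo "iss mismatch rejected"
```

The last call shows why the exact match matters: even a trailing slash makes the two strings differ.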

### Beta Federation Issuer Poll Status

- `BetaFederationIssuerPollStatus object`

  Status of automatic JWKS polling for a federation issuer.

  Anthropic periodically fetches the issuer's signing keys in the
  background. These fields summarize the most recent fetches so you
  can monitor the health of the JWKS endpoint.

  - `consecutive_failures: number`

    Consecutive fetch failures since the last success.

  - `last_fetched_at: string or null`

    When the last successful fetch completed.

    format: date-time

  - `next_poll_at: string or null`

    When the next fetch is scheduled, or `null` if polling is paused.

    format: date-time
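
One way to turn these fields into a monitoring signal is sketched below. The helper `poll_health` and its labels (`paused`, `failing`, `healthy`) are hypothetical, and it assumes the two values have already been extracted from a non-null `poll_status`, with a JSON `null` passed as the literal string `null`.

```bash
# Hypothetical helper. Usage: poll_health CONSECUTIVE_FAILURES NEXT_POLL_AT
# The printed labels are illustrative and are not API values.
poll_health() {
  if [ "$2" = null ]; then
    echo paused    # no fetch is scheduled
  elif [ "$1" -gt 0 ]; then
    echo failing   # still polling, but the latest fetches failed
  else
    echo healthy   # no failures since the last success
  fi
}

poll_health 0 2019-12-27T18:11:19.117Z  # prints "healthy"
poll_health 3 2019-12-27T18:11:19.117Z  # prints "failing"
poll_health 3 null                      # prints "paused"
```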

### Beta JWKS Discovery

- `BetaJWKSDiscovery object`

  JWKS via the issuer's OIDC discovery document.

  - `type: "discovery"`

  - `ca_cert_pem: optional string or null`

    Optional custom CA (PEM) for TLS verification of the JWKS fetch.

    maxLength: 8192

  - `discovery_base: optional string or null`

    Set when the discovery URL differs from `issuer_url`.
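
OpenID Connect Discovery locates the document by appending `/.well-known/openid-configuration` to the issuer URL. The sketch below computes that location so you can check it yourself. The helper `discovery_url` and the `example.com` hosts are hypothetical, and it is an assumption that `discovery_base` receives the same suffix.

```bash
# Hypothetical helper. Usage: discovery_url ISSUER_URL [DISCOVERY_BASE]
discovery_url() {
  # Assumption: discovery_base, when set, stands in for issuer_url as the base.
  base=${2:-$1}
  # Drop one trailing slash before appending the well-known path.
  printf '%s/.well-known/openid-configuration\n' "${base%/}"
}

discovery_url https://token.actions.githubusercontent.com
discovery_url https://issuer.example.com https://oidc.example.com/tenant/
```

Fetching the printed URL with `curl` should return a JSON document whose `jwks_uri` field points at the signing keys.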

### Beta JWKS Explicit URL

- `BetaJWKSExplicitURL object`

  JWKS fetched from a fixed endpoint.

  - `type: "explicit_url"`

  - `url: string`

    JWKS endpoint.

    minLength: 1

  - `ca_cert_pem: optional string or null`

    Optional custom CA (PEM) for TLS verification of the JWKS fetch.

    maxLength: 8192
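
A PEM file spans several lines, so its newlines must be escaped before it can be embedded in a JSON string. A minimal sketch follows; the helper `explicit_jwks` is hypothetical, it assumes neither the URL nor the PEM file contains quotes or backslashes, and it approximates the 8192 limit with the file's byte count.

```bash
# Hypothetical helper. Usage: explicit_jwks JWKS_URL CA_PEM_FILE
# Prints an explicit_url JWKS object as JSON.
explicit_jwks() {
  # Approximate the maxLength check with the file size in bytes.
  if [ $(($(wc -c < "$2"))) -gt 8192 ]; then
    echo "CA file exceeds 8192 bytes" >&2
    return 1
  fi
  # Skip blank lines, strip carriage returns, and end each line with a literal \n.
  pem=$(awk 'NF { sub(/\r/, ""); printf "%s\\n", $0 }' "$2")
  # Assumption: the URL and PEM text need no further JSON escaping.
  printf '{"type": "explicit_url", "url": "%s", "ca_cert_pem": "%s"}\n' "$1" "$pem"
}
```

For example, `explicit_jwks https://idp.example.com/keys ca.pem` (hypothetical URL and file) prints an object suitable for the `jwks` body parameter.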

### Beta JWKS Inline

- `BetaJWKSInline object`

  JWKS supplied directly; no network fetch.

  - `type: "inline"`

  - `keys: array of map[unknown]`

    Inline JWK objects.

    minItems: 1
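
An inline configuration wraps one or more JWK objects in the `keys` array. In this minimal sketch the helper `inline_jwks` is hypothetical, each argument is assumed to be valid JSON already, and the sample keys are placeholders rather than usable key material.

```bash
# Hypothetical helper. Usage: inline_jwks JWK_JSON [JWK_JSON ...]
inline_jwks() {
  # keys requires at least one item.
  [ "$#" -ge 1 ] || return 1
  keys=$1
  shift
  # Join any remaining JWK objects with commas.
  for key in "$@"; do
    keys="$keys, $key"
  done
  printf '{"type": "inline", "keys": [%s]}\n' "$keys"
}

# Placeholder keys: substitute the real public JWK values.
old_key='{"kty": "RSA", "kid": "old", "n": "PLACEHOLDER", "e": "AQAB"}'
new_key='{"kty": "RSA", "kid": "new", "n": "PLACEHOLDER", "e": "AQAB"}'
inline_jwks "$old_key" "$new_key"
```

An update replaces the entire JWKS configuration, so during a key rotation it likely makes sense to send both keys until tokens signed with the old one have expired.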