---
title: List Academy Enrollments
url: https://platform.claude.com/docs/en/api/beta/organization/academy/enrollments/list
---

# List Academy Enrollments

**GET** `/v1/organizations/academy/enrollments`

List the Academy Enrollments of the organization's members. Each one shows a member's progress in one Claude Academy course.

The list includes only current members' enrollments that count toward the organization. An enrollment usually counts toward the organization that the member was signed in to when they enrolled. An enrollment can leave the list without notice, such as when a member leaves the organization or deletes their Claude Academy data.
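
Because enrollments can disappear without notice, one way to spot removals is to compare the IDs from two complete listings. A minimal sketch, assuming you save each listing as a text file with one enrollment `id` per line (the function name and file layout are hypothetical):

```bash
# Hypothetical helper: print IDs found in the previous snapshot but not in the current one.
# Assumption: each file holds one enrollment ID per line, taken from a complete listing.
removed_enrollments() {
    local previous="$1" current="$2"
    # -F fixed strings, -x whole-line match, -v keep only the lines that do not match.
    # grep exits with 1 when it prints nothing, which here just means no removals.
    grep -Fxv -f "$current" "$previous" || [ $? -eq 1 ]
}
```

Compare complete, unfiltered listings only. An ID missing from a single page or a filtered result has not necessarily been removed.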

**Accepted credentials:** an Admin API key with the `read:academy` scope.

This endpoint is available to Claude Enterprise organizations only. It is not available to Claude Platform (Claude Console) organizations, or to organizations with HIPAA readiness enabled.

## Query parameters

- `limit: optional number`

  Number of items to return per page.

  Defaults to `20`. Ranges from `1` to `1000`.

  default: 20, minimum: 1, maximum: 1000

- `order: optional "asc" or "desc"`

  Sort direction. Defaults to `desc`, newest first.

  default: desc

  - `"asc"`

  - `"desc"`

- `order_by: optional "created_at" or "updated_at"`

  Timestamp field to sort by. Defaults to `created_at`. Enrollments with the same timestamp are sorted by `id`.

  default: created_at

  - `"created_at"`

  - `"updated_at"`

- `page: optional string`

  Set to the `next_page` token from the previous response to fetch the next page. Omit it to fetch the first page.

  minLength: 1, maxLength: 1024

- `"updated_at[gt]": optional string`

  Return enrollments whose `updated_at` is after this RFC 3339 timestamp. Also set `order_by=updated_at`. You can combine `[gte]`, `[gt]`, `[lte]`, and `[lt]`. `[gte]` and `[gt]` also return enrollments updated slightly before the timestamp.

  format: date-time

- `"updated_at[gte]": optional string`

  Return enrollments whose `updated_at` is at or after this RFC 3339 timestamp. Also set `order_by=updated_at`. You can combine `[gte]`, `[gt]`, `[lte]`, and `[lt]`. `[gte]` and `[gt]` also return enrollments updated slightly before the timestamp.

  format: date-time

- `"updated_at[lt]": optional string`

  Return enrollments whose `updated_at` is before this RFC 3339 timestamp. Also set `order_by=updated_at`. You can combine `[gte]`, `[gt]`, `[lte]`, and `[lt]`. `[gte]` and `[gt]` also return enrollments updated slightly before the timestamp.

  format: date-time

- `"updated_at[lte]": optional string`

  Return enrollments whose `updated_at` is at or before this RFC 3339 timestamp. Also set `order_by=updated_at`. You can combine `[gte]`, `[gt]`, `[lte]`, and `[lt]`. `[gte]` and `[gt]` also return enrollments updated slightly before the timestamp.

  format: date-time
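
The `updated_at` filters can be combined to request a time window. A minimal sketch, assuming `ANTHROPIC_API_KEY` holds an Admin API key with the `read:academy` scope (the function name is hypothetical, and only the first page is fetched):

```bash
# Hypothetical helper: fetch the first page of enrollments updated from $1 up to, but not including, $2.
# Assumption: ANTHROPIC_API_KEY holds an Admin API key with the read:academy scope.
list_updated_between() {
    local start="$1" end="$2"
    # --get sends the data as a query string; --data-urlencode escapes each value,
    # which matters for the "+" in an offset such as +02:00.
    curl --silent --show-error --fail --get \
        https://api.anthropic.com/v1/organizations/academy/enrollments \
        -H 'anthropic-version: 2026-10-21' \
        -H "Authorization: Bearer $ANTHROPIC_API_KEY" \
        --data-urlencode "updated_at[gte]=$start" \
        --data-urlencode "updated_at[lt]=$end" \
        --data-urlencode 'order_by=updated_at' \
        --data-urlencode 'order=asc' \
        --data-urlencode 'limit=1000'
}
```

For example, call `list_updated_between 2026-12-01T00:00:00Z 2026-12-08T00:00:00Z`. Because `[gte]` can return slightly earlier enrollments, adjacent windows can overlap, so storing results keyed by `id` avoids duplicates.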

## Headers

- `"anthropic-version": optional string`

  The version of the Claude API you want to use.

  Read more about [versioning and our version history](https://platform.claude.com/docs/en/api/versioning?sdk=http).

- `"anthropic-beta": optional array of AnthropicBeta`

  Optional header that specifies one or more beta versions to use.

  - `string`

  - `"computer-use-2024-10-22"`

  - `"computer-use-2025-01-24"`

  - `"output-128k-2025-02-19"`

  - `"mcp-client-2025-04-04"`

  - `"mcp-client-2025-11-20"`

  - `"dev-full-thinking-2025-05-14"`

  - `"interleaved-thinking-2025-05-14"`

  - `"code-execution-2025-05-22"`

  - `"context-1m-2025-08-07"`

  - `"context-management-2025-06-27"`

  - `"model-context-window-exceeded-2025-08-26"`

  - `"fast-mode-2026-02-01"`

  - `"output-300k-2026-03-24"`

  - `"user-profiles-2026-03-24"`

  - `"user-profiles-2026-08-18"`

  - `"user-profiles-2026-09-04"`

  - `"advisor-tool-2026-03-01"`

  - `"managed-agents-2026-04-01"`

  - `"dreaming-2026-04-21"`

  - `"thinking-token-count-2026-05-13"`

  - `"server-side-fallback-2026-06-01"`

  - `"server-side-fallback-2026-07-01"`

  - `"fallback-credit-2026-06-01"`

  - `"fallback-credit-2026-07-01"`

  - `"agent-memory-2026-07-22"`

  - `"mid-conversation-tool-changes-2026-07-01"`

  - `"compact-2026-01-12"`

  - `"computer-use-2025-11-24"`

  - `"mcp-tunnels-2026-06-22"`

  - `"structured-outputs-2025-11-13"`

  - `"task-budgets-2026-03-13"`

  - `"thinking-display-updates-2026-08-18"`

  - `"mid-conversation-output-config-2026-07-01"`

  - `"thinking-binding-controls-2026-08-01"`

  - `"mid-conversation-system-clear-at-2026-08-21"`

  - `"compact-2026-09-04"`

  - `"inline-tools-2026-09-15"`

  - `"mcp-client-2026-09-15"`

  - `"ce-plugins-2026-09-01"`

  - `"spend-limit-reads-2026-09-26"`

  - `"telemetry-destinations-2026-08-11"`

  - `"webhooks-2026-10-07"`

  - `"admin-user-sign-out-2026-10-08"`

  - `"message-threads-2026-08-12"`

  - `"analytics-usage-cost-2026-08-24"`

  - `"experimental-claude-tag-2026-10-21"`

  - `"admin-ip-allowlist-2026-10-22"`

  - `"ce-claude-code-managed-settings-2026-10-06"`

  - `"ce-connectors-2026-09-16"`

  - `"ce-project-tags-2026-10-09"`

  - `"efs-2026-10-01"`

  - `"google-managed-data-controls-2026-09-01"`

  - `"mcp-client-2026-11-21"`

  - `"platform-efs-attestation-2026-11-05"`

  - `"resumption-2026-10-08"`

  - `"thinking-display-titles-2026-12-01"`

  - `"user-profiles-billing-2026-10-01"`
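
This page does not name a beta that the endpoint requires, so the header can usually be left out. If you do need it, here is a minimal sketch that assumes several values are sent as one comma-separated header and that `ANTHROPIC_API_KEY` holds an Admin API key (the function name is hypothetical):

```bash
# Hypothetical helper: list enrollments with one or more beta names passed as arguments.
# Assumption: multiple betas go in a single comma-separated anthropic-beta header.
list_with_betas() {
    local betas
    # Setting IFS inside the subshell makes "$*" join the arguments with commas.
    betas=$(IFS=,; printf '%s' "$*")
    curl --silent --show-error --fail \
        https://api.anthropic.com/v1/organizations/academy/enrollments \
        -H 'anthropic-version: 2026-10-21' \
        -H "anthropic-beta: $betas" \
        -H "Authorization: Bearer $ANTHROPIC_API_KEY"
}
```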

## Returns

- `data: array of BetaAcademyEnrollment`

  - `type: "academy_enrollment"`

    default: academy_enrollment

  - `id: string`

    Tagged ID of the enrollment (`acen_` prefix).

  - `actor: BetaAcademyEnrollmentActor`

    The member this enrollment belongs to. Check `type` before reading the other fields, because other actor types may be added.

    - `BetaAcademyEnrollmentUserActor object`

      The member this enrollment belongs to.

      - `type: "user_actor"`

        default: user_actor

      - `email_address: string or null`

        The member's email address; null if the member has no verified email address.

      - `user_id: string`

        Tagged ID of the user (`user_` prefix).

  - `badge_issued_at: string or null`

    RFC 3339 timestamp of when the member's badge for the course was issued; null while the member has no badge.

    format: date-time

  - `course_id: string`

    ID of the course (`acco_` prefix).

  - `course_title: string or null`

    The course's current title, in English; null when the course is no longer offered to the organization.

  - `created_at: string`

    RFC 3339 timestamp of when the member first enrolled.

    format: date-time

  - `status: BetaAcademyEnrollmentStatus`

    The member's progress in the course. Treat any `type` that you do not recognize as not completed.

    - `BetaAcademyEnrollmentEnrolledStatus object`

      The member has enrolled.

      - `type: "enrolled"`

        default: enrolled

    - `BetaAcademyEnrollmentInProgressStatus object`

      The member has started a lesson.

      - `type: "in_progress"`

        default: in_progress

    - `BetaAcademyEnrollmentCompletedStatus object`

      The member has completed the course.

      - `type: "completed"`

        default: completed

      - `completed_at: string or null`

        RFC 3339 timestamp of when the member completed the course; null when the date is not known.

        format: date-time

    - `BetaAcademyEnrollmentWithdrawnStatus object`

      The member has withdrawn from the course.

      - `type: "withdrawn"`

        default: withdrawn

  - `updated_at: string`

    RFC 3339 timestamp of the most recent of these events: Claude Academy recording the enrollment, a change to `status` or `badge_issued_at`, or the member moving the enrollment to this organization.

    format: date-time

- `next_page: string or null`

  Token to pass as `page` in the next request to retrieve the next page of data.
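
To read the whole list, feed each `next_page` token back in as `page`. A minimal sketch, assuming `jq` is installed, `ANTHROPIC_API_KEY` holds an Admin API key, and a null `next_page` marks the last page (the function name is hypothetical):

```bash
# Hypothetical helper: print every enrollment as one compact JSON object per line.
# Assumptions: jq is installed, and a null next_page means there are no more pages.
list_all_enrollments() {
    local page='' response
    while :; do
        # The page parameter is added only once a token is available.
        response=$(curl --silent --show-error --fail --get \
            https://api.anthropic.com/v1/organizations/academy/enrollments \
            -H 'anthropic-version: 2026-10-21' \
            -H "Authorization: Bearer $ANTHROPIC_API_KEY" \
            --data-urlencode 'limit=1000' \
            ${page:+--data-urlencode "page=$page"}) || return 1

        printf '%s\n' "$response" | jq -c '.data[]'

        # "// empty" turns a null token into an empty string, which ends the loop.
        page=$(printf '%s\n' "$response" | jq -r '.next_page // empty')
        [ -n "$page" ] || break
    done
}
```

The sketch stops at the first failed request and does not retry.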

## Example

```bash
# ANTHROPIC_API_KEY must hold an Admin API key with the read:academy scope.
curl https://api.anthropic.com/v1/organizations/academy/enrollments \
    -H 'anthropic-version: 2026-10-21' \
    -H "Authorization: Bearer $ANTHROPIC_API_KEY"
```

### Response (200)

```json
{
  "data": [
    {
      "id": "acen_01HXYZABCDEFGH",
      "actor": {
        "email_address": "user@example.com",
        "type": "user_actor",
        "user_id": "user_01WxYzAbCdEfGhJkMnPqRsTu"
      },
      "badge_issued_at": "2026-12-08T18:04:10Z",
      "course_id": "acco_tk9do23ky8ac",
      "course_title": "Claude Code 101",
      "created_at": "2026-12-03T16:20:00Z",
      "status": {
        "type": "enrolled"
      },
      "type": "academy_enrollment",
      "updated_at": "2026-12-08T18:04:10Z"
    }
  ],
  "next_page": "next_page"
}
```
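
When reading a response, check `actor.type` before using the actor's other fields, treat any unrecognized `status.type` as not completed, and allow for null values. A minimal sketch, assuming `jq` is installed and one response body arrives on standard input (the function name, column layout, and `-` placeholder are hypothetical):

```bash
# Hypothetical helper: print user ID, email, course, and completion state as tab-separated rows.
# Assumption: jq is installed and stdin holds one response body.
enrollment_report() {
    jq -r '
        .data[]
        # Skip actor types other than user_actor, since their fields may differ.
        | select(.actor.type == "user_actor")
        | [
            .actor.user_id,
            (.actor.email_address // "-"),    # null without a verified email address
            (.course_title // .course_id),    # title is null if no longer offered
            # Only the exact type "completed" counts; any other type does not.
            (if .status.type == "completed" then "completed" else "not completed" end)
          ]
        | @tsv'
}
```

For the response above, this prints one row whose last column is `not completed`, because `status.type` is `enrolled`.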