---
title: List Agent Versions (Amazon Bedrock)
url: https://platform.claude.com/docs/en/api/beta/bedrock/agents/versions/list
---

# List Agent Versions (Amazon Bedrock)

**GET** `/anthropic/v1/agents/{agent_id}/versions`

Lists the versions of a single agent, one page at a time.

## Path parameters

- `agent_id: string`

  Agent ID to list versions for.
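
A minimal sketch of building the request path, assuming `agent_id` follows the same pattern as the `id` field under Returns. The helper name `versions_path` is hypothetical.

```bash
# Hypothetical helper: prints the request path, or fails if the ID looks malformed.
versions_path() {
  local agent_id=$1
  # Assumption: agent_id uses the pattern documented for the returned `id` field.
  # LC_ALL=C keeps the character ranges ASCII-only.
  if ! printf '%s\n' "$agent_id" |
    LC_ALL=C grep -Eq '^agent_(local_)?01[1-9A-HJ-NP-Za-km-z]{22}$'; then
    echo "invalid agent ID: $agent_id" >&2
    return 1
  fi
  printf '/anthropic/v1/agents/%s/versions\n' "$agent_id"
}

versions_path "agent_011CZkYpogX7uDKUyvBTophP"
# /anthropic/v1/agents/agent_011CZkYpogX7uDKUyvBTophP/versions
```

The check only catches malformed IDs locally; it cannot tell whether the agent exists.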

## Query parameters

- `limit: optional number`

  Maximum number of results per page. Defaults to 20; the maximum is 100.

  format: int32, maximum: 100

- `page: optional string`

  Opaque pagination cursor. Pass the `next_page` value from a previous response to fetch the following page.
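
One way to combine the two parameters into a query string is sketched here. The helper name `versions_query` is hypothetical.

```bash
# Hypothetical helper: prints a query string from an optional limit and cursor.
versions_query() {
  local limit=${1:-20}  # documented default
  local page=${2:-}     # empty on the first request
  case $limit in
    *[!0-9]*) echo "limit must be a whole number" >&2; return 1 ;;
  esac
  # 100 is the documented maximum.
  if [ "$limit" -gt 100 ]; then
    echo "limit must be at most 100" >&2
    return 1
  fi
  if [ -n "$page" ]; then
    printf '?limit=%s&page=%s\n' "$limit" "$page"
  else
    printf '?limit=%s\n' "$limit"
  fi
}

versions_query            # ?limit=20
versions_query 50 page_N  # ?limit=50&page=page_N
```

The cursor is passed through unchanged because the documented `next_page` pattern contains only URL-safe characters.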

## Headers

- `"anthropic-version": optional string`

  The version of the Claude API you want to use.

  Read more about [versioning and our version history](https://platform.claude.com/docs/en/api/versioning?sdk=http).

- `"anthropic-beta": optional array of AnthropicBeta`

  This endpoint is in beta: although the header is typed as optional, requests must include `managed-agents-2026-04-01` in it.

  - `string`

  - `"computer-use-2024-10-22"`

  - `"computer-use-2025-01-24"`

  - `"output-128k-2025-02-19"`

  - `"mcp-client-2025-04-04"`

  - `"mcp-client-2025-11-20"`

  - `"dev-full-thinking-2025-05-14"`

  - `"interleaved-thinking-2025-05-14"`

  - `"code-execution-2025-05-22"`

  - `"context-1m-2025-08-07"`

  - `"context-management-2025-06-27"`

  - `"model-context-window-exceeded-2025-08-26"`

  - `"fast-mode-2026-02-01"`

  - `"output-300k-2026-03-24"`

  - `"user-profiles-2026-03-24"`

  - `"user-profiles-2026-08-18"`

  - `"user-profiles-2026-09-04"`

  - `"advisor-tool-2026-03-01"`

  - `"managed-agents-2026-04-01"`

  - `"dreaming-2026-04-21"`

  - `"thinking-token-count-2026-05-13"`

  - `"server-side-fallback-2026-06-01"`

  - `"server-side-fallback-2026-07-01"`

  - `"fallback-credit-2026-06-01"`

  - `"fallback-credit-2026-07-01"`

  - `"agent-memory-2026-07-22"`

  - `"mid-conversation-tool-changes-2026-07-01"`

  - `"compact-2026-01-12"`

  - `"computer-use-2025-11-24"`

  - `"mcp-tunnels-2026-06-22"`

  - `"structured-outputs-2025-11-13"`

  - `"task-budgets-2026-03-13"`

  - `"thinking-display-updates-2026-08-18"`

  - `"mid-conversation-output-config-2026-07-01"`

  - `"thinking-binding-controls-2026-08-01"`

  - `"mid-conversation-system-clear-at-2026-08-21"`

  - `"compact-2026-09-04"`

  - `"inline-tools-2026-09-15"`

  - `"mcp-client-2026-09-15"`

  - `"ce-plugins-2026-09-01"`

  - `"spend-limit-reads-2026-09-26"`

  - `"telemetry-destinations-2026-08-11"`

  - `"webhooks-2026-10-07"`

  - `"admin-user-sign-out-2026-10-08"`

  - `"message-threads-2026-08-12"`

  - `"analytics-usage-cost-2026-08-24"`

  - `"experimental-claude-tag-2026-10-21"`

  - `"admin-ip-allowlist-2026-10-22"`

  - `"ce-claude-code-managed-settings-2026-10-06"`

  - `"ce-connectors-2026-09-16"`

  - `"ce-project-tags-2026-10-09"`

  - `"efs-2026-10-01"`

  - `"google-managed-data-controls-2026-09-01"`

  - `"mcp-client-2026-11-21"`

  - `"platform-efs-attestation-2026-11-05"`

  - `"resumption-2026-10-08"`

  - `"thinking-display-titles-2026-12-01"`

  - `"user-profiles-billing-2026-10-01"`
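
Since `anthropic-beta` is an array that must contain `managed-agents-2026-04-01`, a small sketch like this can keep the required value in place while adding others. Multiple beta names go in the header separated by commas. The helper name `beta_header` is hypothetical, and the extra beta in the usage line is only a placeholder.

```bash
# Hypothetical helper: prints an anthropic-beta header with the required value first.
beta_header() {
  local required="managed-agents-2026-04-01"
  local value=$required
  local beta
  for beta in "$@"; do
    # Skip the required value if the caller passes it again.
    if [ "$beta" != "$required" ]; then
      value="$value,$beta"  # values are comma-separated
    fi
  done
  printf 'anthropic-beta: %s\n' "$value"
}

beta_header "feature1"
# anthropic-beta: managed-agents-2026-04-01,feature1
```

The output can be handed to curl as `-H "$(beta_header)"`.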

## Returns

- `data: array of BetaManagedAgentsBedrockAgentListItem`

  Agent versions.

  - `type: "agent"`

  - `id: string`

    Unique identifier of the agent.

    pattern: ^agent_(local_)?01[1-9A-HJ-NP-Za-km-z]{22}$

  - `archived_at: string or null`

    When the agent was archived. Null if not archived.

    format: date-time

  - `created_at: string`

    When version 1 of the agent was created. This value is the same on every version.

    format: date-time

  - `model: BetaManagedAgentsBedrockAgentListItemModel`

    Model the agent uses. List responses include only the model's `id`.

    - `id: BetaManagedAgentsModel`

      The model that powers your agent.

      See [models](https://docs.anthropic.com/en/docs/models-overview) for additional details and options.

      - `"claude-opus-5-6"`

        Powerful intelligence for coding, knowledge work, and long-running agents

      - `"claude-sonnet-5-6"`

        Efficient model for coding and agents

      - `"claude-fable-5-2"`

        Built for the most ambitious work in coding, enterprise workflows, and the sciences

      - `"claude-haiku-5-5"`

        Fastest model for high-volume, real-time tasks

      - `"claude-sonnet-5-5"`

        Efficient model for coding and agents

      - `"claude-opus-5-5"`

        Powerful intelligence for coding, knowledge work, and long-running agents

      - `"claude-fable-5-1"`

        Frontier intelligence for ambitious tasks across coding, scientific discovery, and enterprise workflows

      - `"claude-sonnet-5"`

        Efficient model for coding and agents

      - `"claude-fable-5"`

        Next generation of intelligence for the hardest knowledge work and coding problems

      - `"claude-opus-5"`

        Powerful intelligence for long-running agents and coding

      - `"claude-opus-4-8"`

        Powerful intelligence for long-running agents and coding

      - `"claude-opus-4-7"`

        Powerful intelligence for long-running agents and coding

      - `"claude-opus-4-6"`

        Powerful intelligence for long-running agents and coding

      - `"claude-sonnet-4-6"`

        Best combination of speed and intelligence

      - `"claude-haiku-4-5"`

      - `"claude-haiku-4-5-20251001"`

      - `"claude-opus-4-5"`

        **Deprecated**: Will reach end-of-life on January 22, 2027. Please migrate to `claude-opus-5-5`. See [model deprecations](https://docs.anthropic.com/en/docs/resources/model-deprecations) for more information.

        Powerful intelligence for long-running agents and coding

      - `"claude-opus-4-5-20251101"`

        **Deprecated**: Will reach end-of-life on January 22, 2027. Please migrate to `claude-opus-5-5`. See [model deprecations](https://docs.anthropic.com/en/docs/resources/model-deprecations) for more information.

        Powerful intelligence for long-running agents and coding

      - `string`

  - `name: string`

    Human-readable name of the agent.

  - `resource_arn: string or null`

    ARN of the agent itself, not of an IAM role. It never changes. Null for an agent that was created without one.

    maxLength: 512

  - `updated_at: string`

    When this version was written.

    format: date-time

  - `version: number`

    The agent version this item represents. When listing agents, this is the agent's current version; when listing an agent's versions, each item has a different version. Starts at 1 and increments when an update changes the agent.

    format: int32

- `next_page: optional string or null`

  Opaque cursor for the next page. Null or omitted when there are no more results.

  pattern: ^page_[A-Za-z0-9_-]+$
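
A minimal sketch of following `next_page` until it is null or omitted. Both function names are hypothetical, and `fetch_page` returns made-up, trimmed bodies so the loop runs offline; in practice it would issue the real request with its argument as the `page` query parameter. The `sed` expression assumes the `next_page` key and its value appear on the same line.

```bash
# Hypothetical stand-in for the HTTP call; $1 is the cursor (empty for the first page).
fetch_page() {
  case $1 in
    "")     echo '{"data": [{"version": 1}], "next_page": "page_N"}' ;;
    page_N) echo '{"data": [{"version": 2}], "next_page": null}' ;;
    *)      return 1 ;;
  esac
}

# Hypothetical helper: prints every response body, one page after another.
fetch_all_pages() {
  local page="" body
  while :; do
    body=$(fetch_page "$page") || return 1
    printf '%s\n' "$body"
    # Captures a cursor matching the documented pattern; null or a missing key yields "".
    page=$(printf '%s\n' "$body" |
      sed -nE 's/.*"next_page"[[:space:]]*:[[:space:]]*"(page_[A-Za-z0-9_-]+)".*/\1/p')
    [ -n "$page" ] || break
  done
}

fetch_all_pages
```

If `jq` is available, `jq -r '.next_page // empty'` is a sturdier way to read the cursor and also yields empty output for both the null and omitted cases.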

## Example

```bash
curl "https://bedrock.$AWS_REGION.amazonaws.com/anthropic/v1/agents/$AGENT_ID/versions" \
    -H 'anthropic-version: 2026-10-21' \
    -H 'anthropic-beta: managed-agents-2026-04-01' \
    --aws-sigv4 "aws:amz:$AWS_REGION:bedrock" \
    --user "$AWS_ACCESS_KEY_ID:$AWS_SECRET_ACCESS_KEY" \
    -H "x-amz-security-token: $AWS_SESSION_TOKEN"
```
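
Only temporary AWS credentials come with a session token, so a reusable version of this request might send `x-amz-security-token` only when `AWS_SESSION_TOKEN` is set. This is a sketch: the name `list_agent_versions` and its optional query-string argument are hypothetical, and it assumes curl 7.75.0 or later for `--aws-sigv4`.

```bash
# Hypothetical wrapper. Usage: list_agent_versions AGENT_ID [QUERY_STRING]
list_agent_versions() {
  local agent_id=$1
  local query=${2:-}
  # Reuse the positional parameters to hold the optional token header.
  set --
  if [ -n "${AWS_SESSION_TOKEN:-}" ]; then
    set -- -H "x-amz-security-token: $AWS_SESSION_TOKEN"
  fi
  # --fail makes curl exit non-zero on HTTP 4xx and 5xx responses.
  curl --silent --show-error --fail \
    "https://bedrock.$AWS_REGION.amazonaws.com/anthropic/v1/agents/$agent_id/versions$query" \
    -H 'anthropic-version: 2026-10-21' \
    -H 'anthropic-beta: managed-agents-2026-04-01' \
    --aws-sigv4 "aws:amz:$AWS_REGION:bedrock" \
    --user "$AWS_ACCESS_KEY_ID:$AWS_SECRET_ACCESS_KEY" \
    "$@"
}

# Example call (needs valid credentials and network access):
#   list_agent_versions "$AGENT_ID" "?limit=100"
```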

### Response (200)

```json
{
  "data": [
    {
      "id": "agent_011CZkYpogX7uDKUyvBTophP",
      "archived_at": null,
      "created_at": "2026-03-15T10:00:00Z",
      "model": {
        "id": "us.anthropic.claude-sonnet-5-5"
      },
      "name": "My First Agent",
      "resource_arn": null,
      "type": "agent",
      "updated_at": "2026-03-15T10:00:00Z",
      "version": 1
    }
  ],
  "next_page": "page_N"
}
```
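
The order of items in `data` is not specified on this page, so a sketch for finding the newest version compares the `version` numbers instead of taking the first or last item. The helper name `highest_version` and the trimmed sample body are hypothetical, and the match assumes each `version` key and its value appear on the same line.

```bash
# Hypothetical helper: reads response JSON on stdin and prints the largest version number.
highest_version() {
  grep -Eo '"version"[[:space:]]*:[[:space:]]*[0-9]+' |
    grep -Eo '[0-9]+$' |  # keep only the number
    sort -n |             # numeric sort, so 10 ranks above 2
    tail -n 1
}

# Made-up sample body, trimmed to the field that matters here.
echo '{"data": [{"version": 2}, {"version": 10}, {"version": 1}]}' | highest_version
# 10
```

When `next_page` is set, the result covers only the pages piped in, so every page needs to be included to find the overall highest version.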