---
title: List Agent Versions
url: https://platform.claude.com/docs/en/api/beta/agents/versions/list
---

# List Agent Versions

See the [Amazon Bedrock version](/docs/en/api/http/beta/bedrock/agents/versions/list.md) of this page.

**GET** `/v1/agents/{agent_id}/versions`

Lists the versions of an agent.

## Path parameters

- `agent_id: string`

  Agent ID to list versions for.

## Query parameters

- `limit: optional number`

  Maximum results per page. Default 20, maximum 100.

  format: int32, maximum: 100

- `page: optional string`

  Opaque pagination cursor. Pass the `next_page` value from a previous response to fetch the next page.
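
As a minimal sketch, the path and query parameters above can be combined into a request URL as follows. The helper name `versions_url` is hypothetical, and the host comes from the curl example on this page.

```python
from typing import Optional
from urllib.parse import quote, urlencode

BASE_URL = "https://api.anthropic.com"  # host used in this page's curl example


def versions_url(
    agent_id: str, limit: Optional[int] = None, page: Optional[str] = None
) -> str:
    """Hypothetical helper: build the URL for one page of agent versions."""
    params = {}
    if limit is not None:
        # The maximum of 100 is documented.
        if limit > 100:
            raise ValueError("limit must be at most 100")
        params["limit"] = limit
    if page is not None:
        # The cursor is opaque, so it is only URL-encoded, never parsed.
        params["page"] = page
    url = f"{BASE_URL}/v1/agents/{quote(agent_id, safe='')}/versions"
    return f"{url}?{urlencode(params)}" if params else url
```

Leaving `limit` out of the query string lets the server apply its default of 20.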

## Headers

- `"anthropic-version": optional string`

  The version of the Claude API you want to use.

  See [versioning and version history](https://platform.claude.com/docs/en/api/versioning?sdk=http) for details.

- `"anthropic-beta": optional array of AnthropicBeta`

  This endpoint is in beta: requests must send `managed-agents-2026-04-01` in this header.

  - `string`

  - `"computer-use-2024-10-22"`

  - `"computer-use-2025-01-24"`

  - `"output-128k-2025-02-19"`

  - `"mcp-client-2025-04-04"`

  - `"mcp-client-2025-11-20"`

  - `"dev-full-thinking-2025-05-14"`

  - `"interleaved-thinking-2025-05-14"`

  - `"code-execution-2025-05-22"`

  - `"context-1m-2025-08-07"`

  - `"context-management-2025-06-27"`

  - `"model-context-window-exceeded-2025-08-26"`

  - `"fast-mode-2026-02-01"`

  - `"output-300k-2026-03-24"`

  - `"user-profiles-2026-03-24"`

  - `"user-profiles-2026-08-18"`

  - `"user-profiles-2026-09-04"`

  - `"advisor-tool-2026-03-01"`

  - `"managed-agents-2026-04-01"`

  - `"dreaming-2026-04-21"`

  - `"thinking-token-count-2026-05-13"`

  - `"server-side-fallback-2026-06-01"`

  - `"server-side-fallback-2026-07-01"`

  - `"fallback-credit-2026-06-01"`

  - `"fallback-credit-2026-07-01"`

  - `"agent-memory-2026-07-22"`

  - `"mid-conversation-tool-changes-2026-07-01"`

  - `"compact-2026-01-12"`

  - `"computer-use-2025-11-24"`

  - `"mcp-tunnels-2026-06-22"`

  - `"structured-outputs-2025-11-13"`

  - `"task-budgets-2026-03-13"`

  - `"thinking-display-updates-2026-08-18"`

  - `"mid-conversation-output-config-2026-07-01"`

  - `"thinking-binding-controls-2026-08-01"`

  - `"mid-conversation-system-clear-at-2026-08-21"`

  - `"compact-2026-09-04"`

  - `"inline-tools-2026-09-15"`

  - `"mcp-client-2026-09-15"`

  - `"ce-plugins-2026-09-01"`

  - `"spend-limit-reads-2026-09-26"`

  - `"telemetry-destinations-2026-08-11"`

  - `"webhooks-2026-10-07"`

  - `"admin-user-sign-out-2026-10-08"`

  - `"message-threads-2026-08-12"`

  - `"analytics-usage-cost-2026-08-24"`

  - `"experimental-claude-tag-2026-10-21"`

  - `"admin-ip-allowlist-2026-10-22"`

  - `"ce-claude-code-managed-settings-2026-10-06"`

  - `"ce-connectors-2026-09-16"`

  - `"ce-project-tags-2026-10-09"`

  - `"efs-2026-10-01"`

  - `"google-managed-data-controls-2026-09-01"`

  - `"mcp-client-2026-11-21"`

  - `"platform-efs-attestation-2026-11-05"`

  - `"resumption-2026-10-08"`

  - `"thinking-display-titles-2026-12-01"`

  - `"user-profiles-billing-2026-10-01"`

- `"anthropic-workspace-id": optional string`

  Optional header to select the Workspace for this request. The value is a Workspace ID (for example, `wrkspc_011CZkZaBF1tNoB5wlCeusgy`).

  Only needed for credentials that can act on more than one Workspace. A credential that belongs to a specific Workspace may omit it; if sent, it must match that Workspace.
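
The header rules above can be sketched as a small builder that always sends the required beta and adds the Workspace header only when one is given. The helper name `build_headers` is hypothetical, the bearer authorization and default version string are copied from the curl example on this page, and several betas are joined with commas in one header.

```python
from typing import Dict, Iterable, Optional

REQUIRED_BETA = "managed-agents-2026-04-01"


def build_headers(
    api_key: str,
    extra_betas: Iterable[str] = (),
    workspace_id: Optional[str] = None,
    version: str = "2026-10-21",  # value used in this page's curl example
) -> Dict[str, str]:
    """Hypothetical helper: assemble request headers for this endpoint."""
    # Put the required beta first and avoid listing it twice.
    betas = [REQUIRED_BETA] + [b for b in extra_betas if b != REQUIRED_BETA]
    headers = {
        "Authorization": f"Bearer {api_key}",
        "anthropic-version": version,
        # Multiple betas are sent as one comma-separated value.
        "anthropic-beta": ",".join(betas),
    }
    if workspace_id is not None:
        # Needed only for credentials that can act on several Workspaces.
        headers["anthropic-workspace-id"] = workspace_id
    return headers
```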

## Returns

- `data: array of BetaManagedAgentsAgent`

  Agent versions.

  - `type: "agent"`

  - `id: string`

  - `archived_at: string or null`

    When the agent was archived. Null if not archived.

    format: date-time

  - `created_at: string`

    A timestamp in RFC 3339 format.

    format: date-time

  - `description: string or null`

  - `execution_identity: BetaManagedAgentsExecutionIdentity`

    Execution principal for runs of this agent. Always present; `{"type": "service_account"}` when runs carry no customer-named principal.

    - `BetaManagedAgentsAWSRoleExecutionIdentity object`

      An AWS IAM role principal as returned in API responses.

      - `type: "aws_role"`

      - `role_arn: string`

        The IAM role's ARN.

    - `BetaManagedAgentsServiceAccountExecutionIdentity object`

      The Anthropic-managed service account as returned in API responses.

      - `type: "service_account"`

  - `mcp_servers: array of BetaManagedAgentsMCPServerURLDefinition`

    - `type: "url"`

    - `name: string`

    - `url: string`

  - `metadata: map[string]`

  - `model: BetaManagedAgentsModelConfig`

    Model identifier and configuration.

    - `id: BetaManagedAgentsModel`

      The model that will power your agent.

      See [models](https://docs.anthropic.com/en/docs/models-overview) for additional details and options.

      - `"claude-opus-5-6"`

        Powerful intelligence for coding, knowledge work, and long-running agents

      - `"claude-sonnet-5-6"`

        Efficient model for coding and agents

      - `"claude-fable-5-2"`

        Built for the most ambitious work in coding, enterprise workflows, and the sciences

      - `"claude-haiku-5-5"`

        Fastest model for high-volume, real-time tasks

      - `"claude-sonnet-5-5"`

        Efficient model for coding and agents

      - `"claude-opus-5-5"`

        Powerful intelligence for coding, knowledge work, and long-running agents

      - `"claude-fable-5-1"`

        Frontier intelligence for ambitious tasks across coding, scientific discovery, and enterprise workflows

      - `"claude-sonnet-5"`

        Efficient model for coding and agents

      - `"claude-fable-5"`

        Next generation of intelligence for the hardest knowledge work and coding problems

      - `"claude-opus-5"`

        Powerful intelligence for long-running agents and coding

      - `"claude-opus-4-8"`

        Powerful intelligence for long-running agents and coding

      - `"claude-opus-4-7"`

        Powerful intelligence for long-running agents and coding

      - `"claude-opus-4-6"`

        Powerful intelligence for long-running agents and coding

      - `"claude-sonnet-4-6"`

        Best combination of speed and intelligence

      - `"claude-haiku-4-5"`

      - `"claude-haiku-4-5-20251001"`

      - `"claude-opus-4-5"`

        **Deprecated**: Will reach end-of-life on January 22, 2027. Please migrate to claude-opus-5-5. Visit https://docs.anthropic.com/en/docs/resources/model-deprecations for more information.

        Powerful intelligence for long-running agents and coding

      - `"claude-opus-4-5-20251101"`

        **Deprecated**: Will reach end-of-life on January 22, 2027. Please migrate to claude-opus-5-5. Visit https://docs.anthropic.com/en/docs/resources/model-deprecations for more information.

        Powerful intelligence for long-running agents and coding

      - `string`

    - `effort: optional BetaManagedAgentsEffortLow or BetaManagedAgentsEffortMedium or BetaManagedAgentsEffortHigh or 2 more`

      How hard Claude works on each inference call. One of `low`, `medium`, `high`, `xhigh`, `max`. Always present; resolved to the per-model default at save time when not supplied.

      - `BetaManagedAgentsEffortLow object`

        Low effort. Favors latency over reasoning depth.

        - `type: "low"`

      - `BetaManagedAgentsEffortMedium object`

        Medium effort. Balances latency and reasoning depth.

        - `type: "medium"`

      - `BetaManagedAgentsEffortHigh object`

        High effort. Favors reasoning depth.

        - `type: "high"`

      - `BetaManagedAgentsEffortXHigh object`

        Extra-high effort. Not all models accept this level.

        - `type: "xhigh"`

      - `BetaManagedAgentsEffortMax object`

        Maximum effort. Favors reasoning depth over latency.

        - `type: "max"`

    - `inference_geo: optional string`

      Geographic region for model inference. When unset, requests fall back to the workspace's `default_inference_geo`.

    - `speed: optional "standard" or "fast"`

      Inference speed mode. `fast` provides significantly faster output token generation at premium pricing. Defaults to `standard`. Not all models support `fast`; invalid combinations are rejected at create time.

      - `"standard"`

      - `"fast"`

  - `multiagent: BetaManagedAgentsMultiagent or null`

    Multiagent orchestration configuration. Null when the agent is single-threaded.

    - `BetaManagedAgentsMultiagentCoordinator object`

      Resolved coordinator topology with a concrete agent roster.

      - `type: "coordinator"`

      - `agents: array of BetaManagedAgentsAgentReference or BetaManagedAgentsAdvisor`

        Agents the coordinator may spawn as session threads, each resolved to a specific version.

        - `BetaManagedAgentsAgentReference object`

          A resolved agent reference with a concrete version.

          - `type: "agent"`

          - `id: string`

          - `version: number`

            format: int32

        - `BetaManagedAgentsAdvisor object`

          Platform advisor roster entry: a model the session's primary thread may consult mid-turn.

          - `type: "advisor"`

          - `model: string`

            The advisor model ID.

    - `BetaManagedAgentsMultiagent20261001 object`

      Resolved multiagent configuration with three members (`advisor`, `subagents`, and `workflows`), each enabled or disabled independently.

      - `type: "multiagent_20261001"`

      - `advisor: BetaManagedAgentsMultiagentAdvisor`

        Whether the session's primary thread can consult an advisor model.

        - `BetaManagedAgentsMultiagentAdvisorEnabled object`

          The session's primary thread can consult `model` mid-turn.

          - `type: "enabled"`

          - `model: string`

            The advisor model ID.

        - `BetaManagedAgentsMultiagentAdvisorDisabled object`

          The agent has no advisor.

          - `type: "disabled"`

      - `subagents: BetaManagedAgentsMultiagentSubagents`

        Whether the agent can spawn session threads.

        - `BetaManagedAgentsMultiagentSubagentsEnabled object`

          The agent can spawn session threads.

          - `type: "enabled"`

          - `inline_agents: BetaManagedAgentsMultiagentInlineAgents`

            Whether the agent can define inline agents, which are not saved, when it spawns session threads.

            - `BetaManagedAgentsMultiagentInlineAgentsEnabled object`

              The agent can define inline agents.

              - `type: "enabled"`

            - `BetaManagedAgentsMultiagentInlineAgentsDisabled object`

              The agent cannot define inline agents.

              - `type: "disabled"`

          - `predefined_agents: array of BetaManagedAgentsAgentReference`

            Saved agents that this agent can spawn as session threads, each resolved to a specific version.

            - `type: "agent"`

            - `id: string`

            - `version: number`

              format: int32

        - `BetaManagedAgentsMultiagentSubagentsDisabled object`

          The agent cannot spawn session threads.

          - `type: "disabled"`

      - `workflows: BetaManagedAgentsMultiagentWorkflows`

        Whether the agent can start workflow runs.

        - `BetaManagedAgentsMultiagentWorkflowsEnabled object`

          The agent can start workflow runs.

          - `type: "enabled"`

          - `inline_agents: BetaManagedAgentsMultiagentInlineAgents`

            Whether a run's plan can define inline agents, which are not saved.

          - `predefined_agents: array of BetaManagedAgentsAgentReference`

            Saved agents that a run's plan can use, each resolved to a specific version.

            - `type: "agent"`

            - `id: string`

            - `version: number`

              format: int32

        - `BetaManagedAgentsMultiagentWorkflowsDisabled object`

          The agent cannot start workflow runs.

          - `type: "disabled"`

  - `name: string`

  - `skills: array of BetaManagedAgentsAnthropicSkill or BetaManagedAgentsCustomSkill`

    - `BetaManagedAgentsAnthropicSkill object`

      A resolved Anthropic-managed skill.

      - `type: "anthropic"`

      - `skill_id: string`

      - `version: string`

    - `BetaManagedAgentsCustomSkill object`

      A resolved user-created custom skill.

      - `type: "custom"`

      - `skill_id: string`

      - `version: string`

  - `system: string or null`

  - `tools: array of BetaManagedAgentsAgentToolset20260401 or BetaManagedAgentsMCPToolset or BetaManagedAgentsCustomTool`

    - `BetaManagedAgentsAgentToolset20260401 object`

      - `type: "agent_toolset_20260401"`

      - `configs: array of BetaManagedAgentsAgentToolConfig`

        - `BetaManagedAgentsBashToolConfig object`

          Configuration for the bash tool.

          - `type: "bash"`

          - `enabled: boolean`

          - `name: "bash"`

          - `permission_policy: BetaManagedAgentsAlwaysAllowPolicy or BetaManagedAgentsAlwaysAskPolicy or BetaManagedAgentsAutoPolicy`

            Permission policy for tool execution.

            - `BetaManagedAgentsAlwaysAllowPolicy object`

              Tool calls are automatically approved without user confirmation.

              - `type: "always_allow"`

            - `BetaManagedAgentsAlwaysAskPolicy object`

              Tool calls require user confirmation before execution.

              - `type: "always_ask"`

            - `BetaManagedAgentsAutoPolicy object`

              The server decides each tool call individually. Based on the tool, its input, and the session content so far, it allows calls it judges safe and denies calls it judges high-risk. When the server cannot reach a judgment, the call evaluates to ask or, for some causes, to deny (for example, when the organization is out of credits or has reached a spend limit).

              - `type: "auto"`

        - `BetaManagedAgentsEditToolConfig object`

          Configuration for the edit tool.

          - `type: "edit"`

          - `enabled: boolean`

          - `name: "edit"`

          - `permission_policy: BetaManagedAgentsAlwaysAllowPolicy or BetaManagedAgentsAlwaysAskPolicy or BetaManagedAgentsAutoPolicy`

            Permission policy for tool execution.

            - `BetaManagedAgentsAlwaysAllowPolicy object`

              Tool calls are automatically approved without user confirmation.

            - `BetaManagedAgentsAlwaysAskPolicy object`

              Tool calls require user confirmation before execution.

            - `BetaManagedAgentsAutoPolicy object`

              The server decides each tool call individually. Based on the tool, its input, and the session content so far, it allows calls it judges safe and denies calls it judges high-risk. When the server cannot reach a judgment, the call evaluates to ask or, for some causes, to deny (for example, when the organization is out of credits or has reached a spend limit).

        - `BetaManagedAgentsReadToolConfig object`

          Configuration for the read tool.

          - `type: "read"`

          - `enabled: boolean`

          - `name: "read"`

          - `permission_policy: BetaManagedAgentsAlwaysAllowPolicy or BetaManagedAgentsAlwaysAskPolicy or BetaManagedAgentsAutoPolicy`

            Permission policy for tool execution.

            - `BetaManagedAgentsAlwaysAllowPolicy object`

              Tool calls are automatically approved without user confirmation.

            - `BetaManagedAgentsAlwaysAskPolicy object`

              Tool calls require user confirmation before execution.

            - `BetaManagedAgentsAutoPolicy object`

              The server decides each tool call individually. Based on the tool, its input, and the session content so far, it allows calls it judges safe and denies calls it judges high-risk. When the server cannot reach a judgment, the call evaluates to ask or, for some causes, to deny (for example, when the organization is out of credits or has reached a spend limit).

        - `BetaManagedAgentsWriteToolConfig object`

          Configuration for the write tool.

          - `type: "write"`

          - `enabled: boolean`

          - `name: "write"`

          - `permission_policy: BetaManagedAgentsAlwaysAllowPolicy or BetaManagedAgentsAlwaysAskPolicy or BetaManagedAgentsAutoPolicy`

            Permission policy for tool execution.

            - `BetaManagedAgentsAlwaysAllowPolicy object`

              Tool calls are automatically approved without user confirmation.

            - `BetaManagedAgentsAlwaysAskPolicy object`

              Tool calls require user confirmation before execution.

            - `BetaManagedAgentsAutoPolicy object`

              The server decides each tool call individually. Based on the tool, its input, and the session content so far, it allows calls it judges safe and denies calls it judges high-risk. When the server cannot reach a judgment, the call evaluates to ask or, for some causes, to deny (for example, when the organization is out of credits or has reached a spend limit).

        - `BetaManagedAgentsGlobToolConfig object`

          Configuration for the glob tool.

          - `type: "glob"`

          - `enabled: boolean`

          - `name: "glob"`

          - `permission_policy: BetaManagedAgentsAlwaysAllowPolicy or BetaManagedAgentsAlwaysAskPolicy or BetaManagedAgentsAutoPolicy`

            Permission policy for tool execution.

            - `BetaManagedAgentsAlwaysAllowPolicy object`

              Tool calls are automatically approved without user confirmation.

            - `BetaManagedAgentsAlwaysAskPolicy object`

              Tool calls require user confirmation before execution.

            - `BetaManagedAgentsAutoPolicy object`

              The server decides each tool call individually. Based on the tool, its input, and the session content so far, it allows calls it judges safe and denies calls it judges high-risk. When the server cannot reach a judgment, the call evaluates to ask or, for some causes, to deny (for example, when the organization is out of credits or has reached a spend limit).

        - `BetaManagedAgentsGrepToolConfig object`

          Configuration for the grep tool.

          - `type: "grep"`

          - `enabled: boolean`

          - `name: "grep"`

          - `permission_policy: BetaManagedAgentsAlwaysAllowPolicy or BetaManagedAgentsAlwaysAskPolicy or BetaManagedAgentsAutoPolicy`

            Permission policy for tool execution.

            - `BetaManagedAgentsAlwaysAllowPolicy object`

              Tool calls are automatically approved without user confirmation.

            - `BetaManagedAgentsAlwaysAskPolicy object`

              Tool calls require user confirmation before execution.

            - `BetaManagedAgentsAutoPolicy object`

              The server decides each tool call individually. Based on the tool, its input, and the session content so far, it allows calls it judges safe and denies calls it judges high-risk. When the server cannot reach a judgment, the call evaluates to ask or, for some causes, to deny (for example, when the organization is out of credits or has reached a spend limit).

        - `BetaManagedAgentsWebFetchToolConfig object`

          Configuration for the web_fetch tool.

          - `type: "web_fetch"`

          - `enabled: boolean`

          - `name: "web_fetch"`

          - `permission_policy: BetaManagedAgentsAlwaysAllowPolicy or BetaManagedAgentsAlwaysAskPolicy or BetaManagedAgentsAutoPolicy`

            Permission policy for tool execution.

            - `BetaManagedAgentsAlwaysAllowPolicy object`

              Tool calls are automatically approved without user confirmation.

            - `BetaManagedAgentsAlwaysAskPolicy object`

              Tool calls require user confirmation before execution.

            - `BetaManagedAgentsAutoPolicy object`

              The server decides each tool call individually. Based on the tool, its input, and the session content so far, it allows calls it judges safe and denies calls it judges high-risk. When the server cannot reach a judgment, the call evaluates to ask or, for some causes, to deny (for example, when the organization is out of credits or has reached a spend limit).

          - `url_sources: BetaManagedAgentsWebFetchURLSources or null`

            Which sources contribute URLs the tool may fetch, always in the object form. Null when not set, which allows every source.

            - `client_tool_results: BetaManagedAgentsWebFetchURLSourceToolFilter or null`

              Which custom tools' results contribute URLs that may be fetched. Null when not set, which allows every custom tool's results.

              - `BetaManagedAgentsWebFetchURLSourceAll object`

                Every URL from this source may be fetched. This is the default.

                - `type: "all"`

              - `BetaManagedAgentsWebFetchURLSourceNone object`

                This source contributes no URLs that may be fetched.

                - `type: "none"`

              - `BetaManagedAgentsWebFetchURLSourceOnly object`

                Only the named tools' results contribute URLs that may be fetched.

                - `type: "only"`

                - `tools: array of BetaManagedAgentsWebFetchURLSourceToolReference`

                  The tools whose results contribute. Between 1 and 128 entries, each with a unique name. An empty list is rejected; use "none" to exclude every tool's results.

                  - `type: "tool_reference"`

                    Must be "tool_reference".

                  - `name: string`

                    Name of the tool. Matching is exact and case-sensitive.

                    minLength: 1, maxLength: 128

              - `BetaManagedAgentsWebFetchURLSourceExcept object`

                Every tool's results contribute URLs that may be fetched, except the named tools' results.

                - `type: "except"`

                - `tools: array of BetaManagedAgentsWebFetchURLSourceToolReference`

                  The tools whose results do not contribute. Between 1 and 128 entries, each with a unique name. An empty list is rejected; use "all" to include every tool's results.

                  - `type: "tool_reference"`

                    Must be "tool_reference".

                  - `name: string`

                    Name of the tool. Matching is exact and case-sensitive.

                    minLength: 1, maxLength: 128

            - `server_tool_results: BetaManagedAgentsWebFetchURLSourceToolFilter or null`

              Which of the web_search and web_fetch tools' results contribute URLs that may be fetched. Null when not set, which allows both.

            - `user_input: BetaManagedAgentsWebFetchURLSourceUserInput or null`

              Whether URLs in the text of user messages may be fetched. Null when not set, which allows them.

              - `BetaManagedAgentsWebFetchURLSourceAll object`

                Every URL from this source may be fetched. This is the default.

              - `BetaManagedAgentsWebFetchURLSourceNone object`

                This source contributes no URLs that may be fetched.

          - `allowed_domains: optional array of string`

          - `blocked_domains: optional array of string`

          - `max_content_tokens: optional number or null`

            format: int32

        - `BetaManagedAgentsWebSearchToolConfig object`

          Configuration for the web_search tool.

          - `type: "web_search"`

          - `enabled: boolean`

          - `name: "web_search"`

          - `permission_policy: BetaManagedAgentsAlwaysAllowPolicy or BetaManagedAgentsAlwaysAskPolicy or BetaManagedAgentsAutoPolicy`

            Permission policy for tool execution.

            - `BetaManagedAgentsAlwaysAllowPolicy object`

              Tool calls are automatically approved without user confirmation.

            - `BetaManagedAgentsAlwaysAskPolicy object`

              Tool calls require user confirmation before execution.

            - `BetaManagedAgentsAutoPolicy object`

              The server decides each tool call individually. Based on the tool, its input, and the session content so far, it allows calls it judges safe and denies calls it judges high-risk. When the server cannot reach a judgment, the call evaluates to ask or, for some causes, to deny (for example, when the organization is out of credits or has reached a spend limit).

          - `allowed_domains: optional array of string`

          - `blocked_domains: optional array of string`

          - `user_location: optional BetaManagedAgentsUserLocation or null`

            Approximate user location for search result localization.

            - `type: "approximate"`

              Location precision. Only "approximate" is supported.

            - `city: optional string or null`

              City name.

              minLength: 1, maxLength: 255

            - `country: optional string or null`

              Two-letter ISO 3166-1 country code, uppercase.

              pattern: ^[A-Z]{2}$

            - `region: optional string or null`

              Region or state name.

              minLength: 1, maxLength: 255

            - `timezone: optional string or null`

              IANA timezone identifier, e.g. "America/Los_Angeles".

              minLength: 1, maxLength: 255

      - `default_config: BetaManagedAgentsAgentToolsetDefaultConfig`

        Resolved default configuration for agent tools.

        - `enabled: boolean`

        - `permission_policy: BetaManagedAgentsAlwaysAllowPolicy or BetaManagedAgentsAlwaysAskPolicy or BetaManagedAgentsAutoPolicy`

          Permission policy for tool execution.

          - `BetaManagedAgentsAlwaysAllowPolicy object`

            Tool calls are automatically approved without user confirmation.

          - `BetaManagedAgentsAlwaysAskPolicy object`

            Tool calls require user confirmation before execution.

          - `BetaManagedAgentsAutoPolicy object`

            The server decides each tool call individually. Based on the tool, its input, and the session content so far, it allows calls it judges safe and denies calls it judges high-risk. When the server cannot reach a judgment, the call evaluates to ask or, for some causes, to deny (for example, when the organization is out of credits or has reached a spend limit).

    - `BetaManagedAgentsMCPToolset object`

      - `type: "mcp_toolset"`

      - `configs: array of BetaManagedAgentsMCPToolConfig`

        - `enabled: boolean`

        - `name: string`

        - `permission_policy: BetaManagedAgentsAlwaysAllowPolicy or BetaManagedAgentsAlwaysAskPolicy or BetaManagedAgentsAutoPolicy`

          Permission policy for tool execution.

          - `BetaManagedAgentsAlwaysAllowPolicy object`

            Tool calls are automatically approved without user confirmation.

          - `BetaManagedAgentsAlwaysAskPolicy object`

            Tool calls require user confirmation before execution.

          - `BetaManagedAgentsAutoPolicy object`

            The server decides each tool call individually. Based on the tool, its input, and the session content so far, it allows calls it judges safe and denies calls it judges high-risk. When the server cannot reach a judgment, the call evaluates to ask or, for some causes, to deny (for example, when the organization is out of credits or has reached a spend limit).

      - `default_config: BetaManagedAgentsMCPToolsetDefaultConfig`

        Resolved default configuration for all tools from an MCP server.

        - `enabled: boolean`

        - `permission_policy: BetaManagedAgentsAlwaysAllowPolicy or BetaManagedAgentsAlwaysAskPolicy or BetaManagedAgentsAutoPolicy`

          Permission policy for tool execution.

          - `BetaManagedAgentsAlwaysAllowPolicy object`

            Tool calls are automatically approved without user confirmation.

          - `BetaManagedAgentsAlwaysAskPolicy object`

            Tool calls require user confirmation before execution.

          - `BetaManagedAgentsAutoPolicy object`

            The server decides each tool call individually. Based on the tool, its input, and the session content so far, it allows calls it judges safe and denies calls it judges high-risk. When the server cannot reach a judgment, the call evaluates to ask or, for some causes, to deny (for example, when the organization is out of credits or has reached a spend limit).

      - `mcp_server_name: string`

    - `BetaManagedAgentsCustomTool object`

      A custom tool as returned in API responses.

      - `type: "custom"`

      - `description: string`

      - `input_schema: BetaManagedAgentsCustomToolInputSchema`

        JSON Schema for custom tool input parameters.

        - `type: "object"`

        - `properties: optional map[unknown] or null`

        - `required: optional array of string or null`

      - `name: string`

      - `permission_policy: optional BetaManagedAgentsAlwaysAllowPolicy or BetaManagedAgentsAlwaysAskPolicy or BetaManagedAgentsAutoPolicy`

        Permission policy for this tool. May be absent when no policy was set, in which case the policy is `always_allow`.

        - `BetaManagedAgentsAlwaysAllowPolicy object`

          Tool calls are automatically approved without user confirmation.

        - `BetaManagedAgentsAlwaysAskPolicy object`

          Tool calls require user confirmation before execution.

        - `BetaManagedAgentsAutoPolicy object`

          The server decides each tool call individually. Based on the tool, its input, and the session content so far, it allows calls it judges safe and denies calls it judges high-risk. When the server cannot reach a judgment, the call evaluates to ask or, for some causes, to deny (for example, when the organization is out of credits or has reached a spend limit).

  - `updated_at: string`

    A timestamp in RFC 3339 format.

    format: date-time

  - `version: number`

    The agent's current version. Starts at 1 and increments when the agent is modified.

    format: int32

- `next_page: optional string or null`

  Opaque cursor for the next page. Null when there are no more results.
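
The `url_sources` filters on the `web_fetch` tool combine null defaults with four filter types. The following sketch shows one way a client might read `client_tool_results` or `server_tool_results` from a returned version. The function `results_contribute` and the tool name `lookup_order` are hypothetical, and the sketch mirrors the field descriptions above rather than the server's own logic.

```python
from typing import Optional


def results_contribute(
    url_sources: Optional[dict], source: str, tool_name: str
) -> bool:
    """Hypothetical helper: do URLs in this tool's results count as fetchable?

    `source` is "client_tool_results" or "server_tool_results".
    """
    # A null url_sources object, or a null filter inside it, allows everything.
    tool_filter = (url_sources or {}).get(source)
    if tool_filter is None:
        return True

    kind = tool_filter["type"]
    if kind == "all":
        return True
    if kind == "none":
        return False
    if kind in ("only", "except"):
        # Names are compared exactly, so the check is case-sensitive.
        listed = tool_name in {ref["name"] for ref in tool_filter["tools"]}
        return listed if kind == "only" else not listed
    raise ValueError(f"unknown filter type: {kind}")


# Hypothetical configuration: only one custom tool may contribute URLs.
example_sources = {
    "client_tool_results": {
        "type": "only",
        "tools": [{"type": "tool_reference", "name": "lookup_order"}],
    },
    "server_tool_results": None,
    "user_input": None,
}
print(results_contribute(example_sources, "client_tool_results", "lookup_order"))  # True
```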

## Example

```bash
# Requires AGENT_ID and ANTHROPIC_API_KEY to be set in the environment.
curl "https://api.anthropic.com/v1/agents/$AGENT_ID/versions" \
    -H 'anthropic-version: 2026-10-21' \
    -H 'anthropic-beta: managed-agents-2026-04-01' \
    -H "Authorization: Bearer $ANTHROPIC_API_KEY"
```
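
A single request returns one page. A minimal sketch of collecting every version, assuming that the `next_page` value is sent back as the `page` query parameter, might look like this. The names `fetch_page` and `iter_versions` and the 30-second timeout are hypothetical; the URL and headers match the curl request above.

```python
import json
import os
from typing import Callable, Iterator, Optional
from urllib.parse import quote, urlencode
from urllib.request import Request, urlopen


def fetch_page(agent_id: str, page: Optional[str] = None) -> dict:
    """Hypothetical helper: request one page of versions."""
    params = {"limit": 100}  # documented maximum page size
    if page is not None:
        params["page"] = page
    url = (
        f"https://api.anthropic.com/v1/agents/{quote(agent_id, safe='')}"
        f"/versions?{urlencode(params)}"
    )
    request = Request(
        url,
        headers={
            "anthropic-version": "2026-10-21",
            "anthropic-beta": "managed-agents-2026-04-01",
            "Authorization": f"Bearer {os.environ['ANTHROPIC_API_KEY']}",
        },
    )
    with urlopen(request, timeout=30) as response:  # timeout is arbitrary
        return json.load(response)


def iter_versions(
    agent_id: str,
    fetch: Callable[[str, Optional[str]], dict] = fetch_page,
) -> Iterator[dict]:
    """Hypothetical helper: yield versions across all pages."""
    page = None
    while True:
        body = fetch(agent_id, page)
        yield from body["data"]
        # Assumption: next_page is passed back as the page parameter.
        page = body.get("next_page")
        if not page:  # null or absent means no more results
            return
```

For example, `list(iter_versions(os.environ["AGENT_ID"]))` would gather all versions. Taking `fetch` as a parameter keeps the paging loop separate from transport, so it can be exercised without network access.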

### Response (200)

```json
{
  "data": [
    {
      "id": "agent_011CZkYpogX7uDKUyvBTophP",
      "archived_at": null,
      "created_at": "2026-03-15T10:00:00Z",
      "description": "A general-purpose starter agent.",
      "execution_identity": {
        "type": "service_account"
      },
      "mcp_servers": [
        {
          "name": "example-mcp",
          "type": "url",
          "url": "https://example-server.modelcontextprotocol.io/sse"
        }
      ],
      "metadata": {
        "foo": "bar"
      },
      "model": {
        "id": "claude-opus-5-5",
        "effort": {
          "type": "low"
        },
        "inference_geo": "inference_geo",
        "speed": "standard"
      },
      "multiagent": null,
      "name": "My First Agent",
      "skills": [
        {
          "skill_id": "xlsx",
          "type": "anthropic",
          "version": "1"
        },
        {
          "skill_id": "skill_011CZkZFNu9hAbo3jZPRgTmx",
          "type": "custom",
          "version": "2"
        }
      ],
      "system": "You are a general-purpose agent that can research, write code, run commands, and use connected tools to complete the user's task end to end.",
      "tools": [
        {
          "configs": [],
          "default_config": {
            "enabled": true,
            "permission_policy": {
              "type": "always_ask"
            }
          },
          "type": "agent_toolset_20260401"
        }
      ],
      "type": "agent",
      "updated_at": "2026-03-15T10:00:00Z",
      "version": 1
    }
  ],
  "next_page": "next_page"
}
```
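
In this response `configs` is empty, so only `default_config` describes the agent tools. The sketch below looks up a tool's permission policy from a returned version, assuming that an entry in `configs` overrides `default_config`. The helper `permission_for` is hypothetical and skips MCP toolsets; the `always_allow` fallback for custom tools follows the schema above.

```python
from typing import Optional

# Tool names listed for agent_toolset_20260401 in the schema above.
AGENT_TOOLS = {
    "bash", "edit", "read", "write", "glob", "grep", "web_fetch", "web_search",
}


def permission_for(agent: dict, tool_name: str) -> Optional[str]:
    """Hypothetical helper: return the policy type, or None if disabled or absent."""
    for tool in agent["tools"]:
        if tool["type"] == "custom" and tool["name"] == tool_name:
            # An absent policy on a custom tool means always_allow.
            policy = tool.get("permission_policy")
            return policy["type"] if policy else "always_allow"
        if tool["type"] == "agent_toolset_20260401" and tool_name in AGENT_TOOLS:
            # Assumption: a per-tool config takes precedence over the default.
            config = next(
                (c for c in tool["configs"] if c["name"] == tool_name),
                tool["default_config"],
            )
            return config["permission_policy"]["type"] if config["enabled"] else None
    return None


# The tools field from the sample response.
sample_agent = {
    "tools": [
        {
            "configs": [],
            "default_config": {
                "enabled": True,
                "permission_policy": {"type": "always_ask"},
            },
            "type": "agent_toolset_20260401",
        }
    ]
}
print(permission_for(sample_agent, "bash"))  # always_ask
```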

## Example (Claude Platform on AWS)

```bash
# Signs the request with AWS SigV4 using credentials from the environment.
curl "https://aws-external-anthropic.$AWS_REGION.api.aws/v1/agents/$AGENT_ID/versions" \
    -H 'anthropic-version: 2026-10-21' \
    -H 'anthropic-beta: managed-agents-2026-04-01' \
    --aws-sigv4 "aws:amz:$AWS_REGION:aws-external-anthropic" \
    --user "$AWS_ACCESS_KEY_ID:$AWS_SECRET_ACCESS_KEY" \
    -H "x-amz-security-token: $AWS_SESSION_TOKEN" \
    -H "anthropic-workspace-id: $ANTHROPIC_AWS_WORKSPACE_ID"
```

## Example (Google Cloud, Anthropic managed)

```bash
# Authenticates with an Application Default Credentials access token from gcloud.
curl "https://claude.googleapis.com/v1/projects/$ANTHROPIC_GOOGLE_CLOUD_PROJECT/locations/global/workspaces/$ANTHROPIC_GOOGLE_CLOUD_WORKSPACE_ID/invoke/v1/agents/$AGENT_ID/versions" \
    -H 'anthropic-version: 2026-10-21' \
    -H 'anthropic-beta: managed-agents-2026-04-01' \
    -H "Authorization: Bearer $(gcloud auth application-default print-access-token)"
```
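
The three curl examples share the same `/v1/agents/{agent_id}/versions` path and differ in the URL prefix and authentication. A rough sketch of selecting the prefix follows; the function `platform_versions_url` and the platform labels are hypothetical, the prefixes and environment variable names come from the examples, and authentication is left out.

```python
import os
from typing import Mapping
from urllib.parse import quote


def platform_versions_url(
    platform: str, agent_id: str, env: Mapping[str, str] = os.environ
) -> str:
    """Hypothetical helper; the platform labels are illustrative only."""
    if platform == "claude_api":
        prefix = "https://api.anthropic.com"
    elif platform == "aws":
        prefix = f"https://aws-external-anthropic.{env['AWS_REGION']}.api.aws"
    elif platform == "google_cloud":
        # The Workspace ID is part of the URL path on Google Cloud.
        prefix = (
            "https://claude.googleapis.com/v1/projects/"
            f"{env['ANTHROPIC_GOOGLE_CLOUD_PROJECT']}/locations/global/workspaces/"
            f"{env['ANTHROPIC_GOOGLE_CLOUD_WORKSPACE_ID']}/invoke"
        )
    else:
        raise ValueError(f"unknown platform: {platform}")
    # The endpoint path is the same in all three examples.
    return f"{prefix}/v1/agents/{quote(agent_id, safe='')}/versions"
```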