---
title: List Agents (Amazon Bedrock)
url: https://platform.claude.com/docs/en/api/beta/bedrock/agents/list
---

# List Agents (Amazon Bedrock)

**GET** `/anthropic/v1/agents`

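Returns a paginated list of agents, optionally filtered by creation time. Archived agents are excluded by default.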

## Query parameters

- `"created_at[gte]": optional string`

  Return agents created at or after this time (inclusive).

  format: date-time

- `"created_at[lte]": optional string`

  Return agents created at or before this time (inclusive).

  format: date-time

- `include_archived: optional boolean`

  Include archived agents in results. Defaults to `false`.

- `limit: optional number`

  Maximum number of results per page. Defaults to 20; the maximum is 100.

  format: int32, maximum: 100

- `page: optional string`

  Opaque pagination cursor. Pass the `next_page` value from a previous response.
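
The `created_at` filter names contain square brackets and their values contain colons, so both are worth percent-encoding before they go into a URL (curl otherwise treats unescaped brackets as a URL glob). The following is a minimal sketch of building such a query string. The helpers `encode` and `build_query` and the sample values are hypothetical, and `encode` assumes that only `[`, `]`, `:`, and `+` need escaping for these parameters.

```bash
# Hypothetical helper: percent-encode only [ ] : and +
# (assumption: no other reserved characters appear in these parameters).
encode() {
  printf '%s' "$1" | sed -e 's/\[/%5B/g' -e 's/]/%5D/g' -e 's/:/%3A/g' -e 's/+/%2B/g'
}

# Hypothetical helper: join alternating name/value arguments into a query string.
build_query() {
  query=""
  while [ "$#" -ge 2 ]; do
    query="${query:+$query&}$(encode "$1")=$(encode "$2")"
    shift 2
  done
  printf '%s\n' "$query"
}

build_query 'created_at[gte]' '2026-03-01T00:00:00Z' include_archived true limit 50
# prints: created_at%5Bgte%5D=2026-03-01T00%3A00%3A00Z&include_archived=true&limit=50
```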

## Headers

- `"anthropic-version": optional string`

  The version of the Claude API you want to use.

  See [versioning and version history](https://platform.claude.com/docs/en/api/versioning?sdk=http) for details.

- `"anthropic-beta": optional array of AnthropicBeta`

  Although the header is typed as optional, this endpoint is in beta, so requests must include `managed-agents-2026-04-01` in it.

  - `string`

  - `"computer-use-2024-10-22"`

  - `"computer-use-2025-01-24"`

  - `"output-128k-2025-02-19"`

  - `"mcp-client-2025-04-04"`

  - `"mcp-client-2025-11-20"`

  - `"dev-full-thinking-2025-05-14"`

  - `"interleaved-thinking-2025-05-14"`

  - `"code-execution-2025-05-22"`

  - `"context-1m-2025-08-07"`

  - `"context-management-2025-06-27"`

  - `"model-context-window-exceeded-2025-08-26"`

  - `"fast-mode-2026-02-01"`

  - `"output-300k-2026-03-24"`

  - `"user-profiles-2026-03-24"`

  - `"user-profiles-2026-08-18"`

  - `"user-profiles-2026-09-04"`

  - `"advisor-tool-2026-03-01"`

  - `"managed-agents-2026-04-01"`

  - `"dreaming-2026-04-21"`

  - `"thinking-token-count-2026-05-13"`

  - `"server-side-fallback-2026-06-01"`

  - `"server-side-fallback-2026-07-01"`

  - `"fallback-credit-2026-06-01"`

  - `"fallback-credit-2026-07-01"`

  - `"agent-memory-2026-07-22"`

  - `"mid-conversation-tool-changes-2026-07-01"`

  - `"compact-2026-01-12"`

  - `"computer-use-2025-11-24"`

  - `"mcp-tunnels-2026-06-22"`

  - `"structured-outputs-2025-11-13"`

  - `"task-budgets-2026-03-13"`

  - `"thinking-display-updates-2026-08-18"`

  - `"mid-conversation-output-config-2026-07-01"`

  - `"thinking-binding-controls-2026-08-01"`

  - `"mid-conversation-system-clear-at-2026-08-21"`

  - `"compact-2026-09-04"`

  - `"inline-tools-2026-09-15"`

  - `"mcp-client-2026-09-15"`

  - `"ce-plugins-2026-09-01"`

  - `"spend-limit-reads-2026-09-26"`

  - `"telemetry-destinations-2026-08-11"`

  - `"webhooks-2026-10-07"`

  - `"admin-user-sign-out-2026-10-08"`

  - `"message-threads-2026-08-12"`

  - `"analytics-usage-cost-2026-08-24"`

  - `"experimental-claude-tag-2026-10-21"`

  - `"admin-ip-allowlist-2026-10-22"`

  - `"ce-claude-code-managed-settings-2026-10-06"`

  - `"ce-connectors-2026-09-16"`

  - `"ce-project-tags-2026-10-09"`

  - `"efs-2026-10-01"`

  - `"google-managed-data-controls-2026-09-01"`

  - `"mcp-client-2026-11-21"`

  - `"platform-efs-attestation-2026-11-05"`

  - `"resumption-2026-10-08"`

  - `"thinking-display-titles-2026-12-01"`

  - `"user-profiles-billing-2026-10-01"`
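
Because `anthropic-beta` is an array that must contain `managed-agents-2026-04-01`, it can help to assemble the header in one place. This is a minimal sketch, assuming multiple values are sent as a single comma-separated header; the `beta_header` helper is hypothetical, and the extra beta in the sample call is only an illustration.

```bash
# Hypothetical helper: print an anthropic-beta header that always starts
# with the required value, followed by any extra betas passed as arguments.
beta_header() {
  required="managed-agents-2026-04-01"
  value="$required"
  for beta in "$@"; do
    # Skip the required value so it is not listed twice.
    if [ "$beta" != "$required" ]; then
      # Assumption: array values are joined with commas.
      value="$value,$beta"
    fi
  done
  printf 'anthropic-beta: %s\n' "$value"
}

beta_header agent-memory-2026-07-22
# prints: anthropic-beta: managed-agents-2026-04-01,agent-memory-2026-07-22
```

The output can be passed to curl as `-H "$(beta_header)"`.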

## Returns

- `data: array of BetaManagedAgentsBedrockAgentListItem`

  List of agents.

  - `type: "agent"`

  - `id: string`

    Unique identifier of the agent.

    pattern: `^agent_(local_)?01[1-9A-HJ-NP-Za-km-z]{22}$`

  - `archived_at: string or null`

    When the agent was archived. Null if not archived.

    format: date-time

  - `created_at: string`

    When version 1 of the agent was created. This value is the same on every version.

    format: date-time

  - `model: BetaManagedAgentsBedrockAgentListItemModel`

    Model the agent uses. A list returns only the model's `id`.

    - `id: BetaManagedAgentsModel`

      The model that powers the agent.

      See [models](https://docs.anthropic.com/en/docs/models-overview) for additional details and options.

      - `"claude-opus-5-6"`

        Powerful intelligence for coding, knowledge work, and long-running agents

      - `"claude-sonnet-5-6"`

        Efficient model for coding and agents

      - `"claude-fable-5-2"`

        Built for the most ambitious work in coding, enterprise workflows, and the sciences

      - `"claude-haiku-5-5"`

        Fastest model for high-volume, real-time tasks

      - `"claude-sonnet-5-5"`

        Efficient model for coding and agents

      - `"claude-opus-5-5"`

        Powerful intelligence for coding, knowledge work, and long-running agents

      - `"claude-fable-5-1"`

        Frontier intelligence for ambitious tasks across coding, scientific discovery, and enterprise workflows

      - `"claude-sonnet-5"`

        Efficient model for coding and agents

      - `"claude-fable-5"`

        Next generation of intelligence for the hardest knowledge work and coding problems

      - `"claude-opus-5"`

        Powerful intelligence for long-running agents and coding

      - `"claude-opus-4-8"`

        Powerful intelligence for long-running agents and coding

      - `"claude-opus-4-7"`

        Powerful intelligence for long-running agents and coding

      - `"claude-opus-4-6"`

        Powerful intelligence for long-running agents and coding

      - `"claude-sonnet-4-6"`

        Best combination of speed and intelligence

      - `"claude-haiku-4-5"`

      - `"claude-haiku-4-5-20251001"`

      - `"claude-opus-4-5"`

        **Deprecated**: Will reach end-of-life on January 22, 2027. Please migrate to `claude-opus-5-5`. See [model deprecations](https://docs.anthropic.com/en/docs/resources/model-deprecations) for more information.

        Powerful intelligence for long-running agents and coding

      - `"claude-opus-4-5-20251101"`

        **Deprecated**: Will reach end-of-life on January 22, 2027. Please migrate to `claude-opus-5-5`. See [model deprecations](https://docs.anthropic.com/en/docs/resources/model-deprecations) for more information.

        Powerful intelligence for long-running agents and coding

      - `string`

  - `name: string`

    Human-readable name of the agent.

  - `resource_arn: string or null`

    ARN of the agent itself, not of an IAM role. This value never changes. Null if the agent was created without one.

    maxLength: 512

  - `updated_at: string`

    When the version shown in this item was written.

    format: date-time

  - `version: number`

    The agent version this item shows. When listing agents, this is the agent's current version; when listing an agent's versions, each item shows a different version. Starts at 1 and increments when an update changes the agent.

    format: int32

- `next_page: optional string or null`

  Opaque cursor for the next page. Null or omitted when there are no more results.

  pattern: `^page_[A-Za-z0-9_-]+$`
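
The `id` and `next_page` patterns above can be checked locally before a value is reused in another request. A minimal sketch follows; the function names `is_agent_id` and `is_page_cursor` are hypothetical, while the regular expressions are copied from the field definitions.

```bash
# Hypothetical helper: succeed if the argument matches the agent id pattern.
# LC_ALL=C keeps the character ranges to plain ASCII ordering.
is_agent_id() {
  printf '%s\n' "$1" | LC_ALL=C grep -Eq '^agent_(local_)?01[1-9A-HJ-NP-Za-km-z]{22}$'
}

# Hypothetical helper: succeed if the argument matches the cursor pattern.
is_page_cursor() {
  printf '%s\n' "$1" | LC_ALL=C grep -Eq '^page_[A-Za-z0-9_-]+$'
}

if is_agent_id "agent_011CZkYpogX7uDKUyvBTophP"; then
  echo "valid agent id"
fi
# prints: valid agent id
```

The 22-character suffix of an agent `id` excludes `0`, `I`, `O`, and `l`. A match only confirms the shape of the value, not that the agent or page exists.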

## Example

```bash
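# Requires curl 7.75.0 or later (for --aws-sigv4) and AWS credentials in the environment.
# The x-amz-security-token header is needed only for temporary credentials.
curl "https://bedrock.$AWS_REGION.amazonaws.com/anthropic/v1/agents" \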
    -H 'anthropic-version: 2026-10-21' \
    -H 'anthropic-beta: managed-agents-2026-04-01' \
    --aws-sigv4 "aws:amz:$AWS_REGION:bedrock" \
    --user "$AWS_ACCESS_KEY_ID:$AWS_SECRET_ACCESS_KEY" \
    -H "x-amz-security-token: $AWS_SESSION_TOKEN"
```
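
To combine this request with query parameters, one option is a small wrapper that forwards extra curl arguments and sends the session token only when it is set. This is a minimal sketch: the `list_agents` name and the sample filter values are hypothetical, while the URL, headers, and signing options match the request above.

```bash
# Hypothetical wrapper around the request above.
# --get moves any --data / --data-urlencode arguments into the query string.
list_agents() {
  curl --silent --show-error --fail --get \
    "https://bedrock.$AWS_REGION.amazonaws.com/anthropic/v1/agents" \
    -H 'anthropic-version: 2026-10-21' \
    -H 'anthropic-beta: managed-agents-2026-04-01' \
    --aws-sigv4 "aws:amz:$AWS_REGION:bedrock" \
    --user "$AWS_ACCESS_KEY_ID:$AWS_SECRET_ACCESS_KEY" \
    ${AWS_SESSION_TOKEN:+-H "x-amz-security-token: $AWS_SESSION_TOKEN"} \
    "$@"
}

# Usage (makes a network request; filter values are illustrative):
#   list_agents \
#     --data-urlencode 'created_at%5Bgte%5D=2026-03-01T00:00:00Z' \
#     --data 'include_archived=true'
```

`--data-urlencode` encodes only the value after `=`, so the brackets in the parameter name are written pre-encoded as `%5B` and `%5D`.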

### Response (200)

```json
{
  "data": [
    {
      "id": "agent_011CZkYpogX7uDKUyvBTophP",
      "archived_at": null,
      "created_at": "2026-03-15T10:00:00Z",
      "model": {
        "id": "us.anthropic.claude-sonnet-5-5"
      },
      "name": "My First Agent",
      "resource_arn": null,
      "type": "agent",
      "updated_at": "2026-03-15T10:00:00Z",
      "version": 1
    }
  ],
  "next_page": "page_N"
}
```
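
A non-null `next_page` means more results are available, and passing it back as `page` fetches them. The loop below is a minimal sketch of walking every page. The helpers `fetch_page` and `list_all_pages` are hypothetical, and the `sed` extraction assumes the `next_page` key and its value appear on the same line of the response.

```bash
# Hypothetical helper: fetch one page; $1 is the cursor (empty for the first page).
# The cursor pattern allows only URL-safe characters, so it is passed unencoded.
fetch_page() {
  curl --silent --show-error --fail \
    "https://bedrock.$AWS_REGION.amazonaws.com/anthropic/v1/agents?limit=100${1:+&page=$1}" \
    -H 'anthropic-version: 2026-10-21' \
    -H 'anthropic-beta: managed-agents-2026-04-01' \
    --aws-sigv4 "aws:amz:$AWS_REGION:bedrock" \
    --user "$AWS_ACCESS_KEY_ID:$AWS_SECRET_ACCESS_KEY" \
    ${AWS_SESSION_TOKEN:+-H "x-amz-security-token: $AWS_SESSION_TOKEN"}
}

# Hypothetical helper: print each page's JSON body until next_page is null or omitted.
list_all_pages() {
  cursor=""
  while :; do
    body=$(fetch_page "$cursor") || return 1
    printf '%s\n' "$body"
    # Assumption: the key and its value are on one line.
    # A null or missing next_page yields an empty string, which ends the loop.
    cursor=$(printf '%s\n' "$body" |
      sed -n 's/.*"next_page"[[:space:]]*:[[:space:]]*"\(page_[A-Za-z0-9_-]*\)".*/\1/p')
    [ -n "$cursor" ] || break
  done
}

# Usage (makes network requests):
#   list_all_pages > agents-pages.json
```

The cursor is passed back unchanged because it is opaque. Where `jq` is available, `jq -r '.next_page // empty'` is a sturdier way to read it.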