---
title: List Agents
url: https://platform.claude.com/docs/en/api/beta/agents/list
---

# List Agents

See the [Amazon Bedrock version](/docs/en/api/http/beta/bedrock/agents/list.md) of this page.

**GET** `/v1/agents`

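Returns a paginated list of agents, optionally filtered by creation time. Archived agents are excluded unless `include_archived` is set to `true`.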

## Query parameters

- `"created_at[gte]": optional string`

  Return agents created at or after this time (inclusive).

  format: date-time

- `"created_at[lte]": optional string`

  Return agents created at or before this time (inclusive).

  format: date-time

- `include_archived: optional boolean`

  Include archived agents in results. Defaults to `false`.

- `limit: optional number`

  Maximum results per page. Default 20, maximum 100.

  format: int32, maximum: 100

- `page: optional string`

  Opaque pagination cursor, taken from the `next_page` field of a previous response.
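
The following is a minimal sketch of how these parameters might be combined to list agents created in an inclusive time window. The function name `list_agents_between` and its arguments are hypothetical. The base URL and headers are copied from this page's own `curl` example.

```bash
# Hypothetical helper: list agents created between two timestamps (inclusive).
# Usage: list_agents_between START END [LIMIT]
list_agents_between() {
  local start="$1" end="$2" limit="${3:-20}"  # 20 is the documented default

  # Reject values above the documented maximum before sending a request.
  if [ "$limit" -gt 100 ]; then
    echo "limit must be at most 100" >&2
    return 2
  fi

  # --get moves the --data-urlencode pairs into the query string.
  curl --silent --show-error --fail --get 'https://api.anthropic.com/v1/agents' \
    --data-urlencode "created_at[gte]=$start" \
    --data-urlencode "created_at[lte]=$end" \
    --data-urlencode "limit=$limit" \
    -H 'anthropic-version: 2026-10-21' \
    -H 'anthropic-beta: managed-agents-2026-04-01' \
    -H "Authorization: Bearer $ANTHROPIC_API_KEY"
}
```

For example, `list_agents_between 2026-03-01T00:00:00Z 2026-03-31T23:59:59Z 50` would request up to 50 agents created in March 2026. Encoding the values matters for timestamps with an offset such as `+02:00`, because an unencoded `+` in a query string is commonly decoded as a space.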

## Headers

- `"anthropic-version": optional string`

  The version of the Claude API you want to use.

  Read more about [versioning and our version history](https://platform.claude.com/docs/en/api/versioning?sdk=http).

- `"anthropic-beta": optional array of AnthropicBeta`

  Although this header is marked optional, this endpoint is in beta, so requests must send `managed-agents-2026-04-01` in it.

  - `string`

  - `"computer-use-2024-10-22"`

  - `"computer-use-2025-01-24"`

  - `"output-128k-2025-02-19"`

  - `"mcp-client-2025-04-04"`

  - `"mcp-client-2025-11-20"`

  - `"dev-full-thinking-2025-05-14"`

  - `"interleaved-thinking-2025-05-14"`

  - `"code-execution-2025-05-22"`

  - `"context-1m-2025-08-07"`

  - `"context-management-2025-06-27"`

  - `"model-context-window-exceeded-2025-08-26"`

  - `"fast-mode-2026-02-01"`

  - `"output-300k-2026-03-24"`

  - `"user-profiles-2026-03-24"`

  - `"user-profiles-2026-08-18"`

  - `"user-profiles-2026-09-04"`

  - `"advisor-tool-2026-03-01"`

  - `"managed-agents-2026-04-01"`

  - `"dreaming-2026-04-21"`

  - `"thinking-token-count-2026-05-13"`

  - `"server-side-fallback-2026-06-01"`

  - `"server-side-fallback-2026-07-01"`

  - `"fallback-credit-2026-06-01"`

  - `"fallback-credit-2026-07-01"`

  - `"agent-memory-2026-07-22"`

  - `"mid-conversation-tool-changes-2026-07-01"`

  - `"compact-2026-01-12"`

  - `"computer-use-2025-11-24"`

  - `"mcp-tunnels-2026-06-22"`

  - `"structured-outputs-2025-11-13"`

  - `"task-budgets-2026-03-13"`

  - `"thinking-display-updates-2026-08-18"`

  - `"mid-conversation-output-config-2026-07-01"`

  - `"thinking-binding-controls-2026-08-01"`

  - `"mid-conversation-system-clear-at-2026-08-21"`

  - `"compact-2026-09-04"`

  - `"inline-tools-2026-09-15"`

  - `"mcp-client-2026-09-15"`

  - `"ce-plugins-2026-09-01"`

  - `"spend-limit-reads-2026-09-26"`

  - `"telemetry-destinations-2026-08-11"`

  - `"webhooks-2026-10-07"`

  - `"admin-user-sign-out-2026-10-08"`

  - `"message-threads-2026-08-12"`

  - `"analytics-usage-cost-2026-08-24"`

  - `"experimental-claude-tag-2026-10-21"`

  - `"admin-ip-allowlist-2026-10-22"`

  - `"ce-claude-code-managed-settings-2026-10-06"`

  - `"ce-connectors-2026-09-16"`

  - `"ce-project-tags-2026-10-09"`

  - `"efs-2026-10-01"`

  - `"google-managed-data-controls-2026-09-01"`

  - `"mcp-client-2026-11-21"`

  - `"platform-efs-attestation-2026-11-05"`

  - `"resumption-2026-10-08"`

  - `"thinking-display-titles-2026-12-01"`

  - `"user-profiles-billing-2026-10-01"`

- `"anthropic-workspace-id": optional string`

  Optional header to select the Workspace for this request. The value is a Workspace ID (for example, `wrkspc_011CZkZaBF1tNoB5wlCeusgy`).

  Only needed for credentials that can act on more than one Workspace. A credential that belongs to a specific Workspace may omit it; if sent, it must match that Workspace.
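
One way to apply these header rules is sketched here: the beta header is always sent, and `anthropic-workspace-id` is added only when a Workspace is selected. The function name `agents_get` and the environment variable `ANTHROPIC_WORKSPACE_ID` are hypothetical; the base URL, version value, and authorization header are copied from this page's own `curl` example.

```bash
# Hypothetical helper: send a GET request with the headers this endpoint expects.
# Usage: agents_get PATH [EXTRA_CURL_ARGS...]
agents_get() {
  local path="$1"
  shift

  # ANTHROPIC_WORKSPACE_ID is an assumed variable name. Append the header only
  # when it is set, since a credential bound to one Workspace may omit it.
  if [ -n "${ANTHROPIC_WORKSPACE_ID:-}" ]; then
    set -- "$@" -H "anthropic-workspace-id: $ANTHROPIC_WORKSPACE_ID"
  fi

  curl --silent --show-error --fail "https://api.anthropic.com$path" \
    -H 'anthropic-version: 2026-10-21' \
    -H 'anthropic-beta: managed-agents-2026-04-01' \
    -H "Authorization: Bearer $ANTHROPIC_API_KEY" \
    "$@"
}
```

With this sketch, `agents_get /v1/agents` works unchanged for both kinds of credential; only the environment differs.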

## Returns

- `data: array of BetaManagedAgentsAgent`

  List of agents.

  - `type: "agent"`

  - `id: string`

  - `archived_at: string or null`

    When the agent was archived. Null if not archived.

    format: date-time

  - `created_at: string`

    When the agent was created, as an RFC 3339 timestamp.

    format: date-time

  - `description: string or null`

  - `execution_identity: BetaManagedAgentsExecutionIdentity`

    Execution principal for runs of this agent. Always present; `{"type": "service_account"}` when runs carry no customer-named principal.

    - `BetaManagedAgentsAWSRoleExecutionIdentity object`

      An AWS IAM role principal as returned in API responses.

      - `type: "aws_role"`

      - `role_arn: string`

        The IAM role's ARN.

    - `BetaManagedAgentsServiceAccountExecutionIdentity object`

      The Anthropic-managed service account as returned in API responses.

      - `type: "service_account"`

  - `mcp_servers: array of BetaManagedAgentsMCPServerURLDefinition`

    - `type: "url"`

    - `name: string`

    - `url: string`

  - `metadata: map[string]`

  - `model: BetaManagedAgentsModelConfig`

    Model identifier and configuration.

    - `id: BetaManagedAgentsModel`

      The model that powers the agent.

      See [models](https://docs.anthropic.com/en/docs/models-overview) for additional details and options.

      - `"claude-opus-5-6"`

        Powerful intelligence for coding, knowledge work, and long-running agents

      - `"claude-sonnet-5-6"`

        Efficient model for coding and agents

      - `"claude-fable-5-2"`

        Built for the most ambitious work in coding, enterprise workflows, and the sciences

      - `"claude-haiku-5-5"`

        Fastest model for high-volume, real-time tasks

      - `"claude-sonnet-5-5"`

        Efficient model for coding and agents

      - `"claude-opus-5-5"`

        Powerful intelligence for coding, knowledge work, and long-running agents

      - `"claude-fable-5-1"`

        Frontier intelligence for ambitious tasks across coding, scientific discovery, and enterprise workflows

      - `"claude-sonnet-5"`

        Efficient model for coding and agents

      - `"claude-fable-5"`

        Next generation of intelligence for the hardest knowledge work and coding problems

      - `"claude-opus-5"`

        Powerful intelligence for long-running agents and coding

      - `"claude-opus-4-8"`

        Powerful intelligence for long-running agents and coding

      - `"claude-opus-4-7"`

        Powerful intelligence for long-running agents and coding

      - `"claude-opus-4-6"`

        Powerful intelligence for long-running agents and coding

      - `"claude-sonnet-4-6"`

        Best combination of speed and intelligence

      - `"claude-haiku-4-5"`

      - `"claude-haiku-4-5-20251001"`

      - `"claude-opus-4-5"`

        **Deprecated**: Will reach end-of-life on January 22, 2027. Please migrate to `claude-opus-5-5`. See [model deprecations](https://docs.anthropic.com/en/docs/resources/model-deprecations) for more information.

        Powerful intelligence for long-running agents and coding

      - `"claude-opus-4-5-20251101"`

        **Deprecated**: Will reach end-of-life on January 22, 2027. Please migrate to `claude-opus-5-5`. See [model deprecations](https://docs.anthropic.com/en/docs/resources/model-deprecations) for more information.

        Powerful intelligence for long-running agents and coding

      - `string`

    - `effort: optional BetaManagedAgentsEffortLow or BetaManagedAgentsEffortMedium or BetaManagedAgentsEffortHigh or 2 more`

      How hard Claude works on each inference call. An object whose `type` is one of `low`, `medium`, `high`, `xhigh`, or `max`. Always present; when not supplied, it is resolved to the per-model default at save time.

      - `BetaManagedAgentsEffortLow object`

        Low effort. Favors latency over reasoning depth.

        - `type: "low"`

      - `BetaManagedAgentsEffortMedium object`

        Medium effort. Balances latency and reasoning depth.

        - `type: "medium"`

      - `BetaManagedAgentsEffortHigh object`

        High effort. Favors reasoning depth.

        - `type: "high"`

      - `BetaManagedAgentsEffortXHigh object`

        Extra-high effort. Not all models accept this level.

        - `type: "xhigh"`

      - `BetaManagedAgentsEffortMax object`

        Maximum effort. Favors reasoning depth over latency.

        - `type: "max"`

    - `inference_geo: optional string`

      Geographic region for model inference. When unset, requests fall back to the workspace's `default_inference_geo`.

    - `speed: optional "standard" or "fast"`

      Inference speed mode. `fast` provides significantly faster output token generation at premium pricing. Defaults to `standard`. Not all models support `fast`; invalid combinations are rejected at create time.

      - `"standard"`

      - `"fast"`

  - `multiagent: BetaManagedAgentsMultiagent or null`

    Multiagent orchestration configuration. Null when the agent is single-threaded.

    - `BetaManagedAgentsMultiagentCoordinator object`

      Resolved coordinator topology with a concrete agent roster.

      - `type: "coordinator"`

      - `agents: array of BetaManagedAgentsAgentReference or BetaManagedAgentsAdvisor`

        Agents the coordinator may spawn as session threads, each resolved to a specific version.

        - `BetaManagedAgentsAgentReference object`

          A resolved agent reference with a concrete version.

          - `type: "agent"`

          - `id: string`

          - `version: number`

            format: int32

        - `BetaManagedAgentsAdvisor object`

          Platform advisor roster entry: a model the session's primary thread may consult mid-turn.

          - `type: "advisor"`

          - `model: string`

            The advisor model ID.

    - `BetaManagedAgentsMultiagent20261001 object`

      Resolved multiagent configuration with three members (`advisor`, `subagents`, and `workflows`), each enabled or disabled independently.

      - `type: "multiagent_20261001"`

      - `advisor: BetaManagedAgentsMultiagentAdvisor`

        Whether the session's primary thread can consult an advisor model.

        - `BetaManagedAgentsMultiagentAdvisorEnabled object`

          The session's primary thread can consult `model` mid-turn.

          - `type: "enabled"`

          - `model: string`

            The advisor model ID.

        - `BetaManagedAgentsMultiagentAdvisorDisabled object`

          The agent has no advisor.

          - `type: "disabled"`

      - `subagents: BetaManagedAgentsMultiagentSubagents`

        Whether the agent can spawn session threads.

        - `BetaManagedAgentsMultiagentSubagentsEnabled object`

          The agent can spawn session threads.

          - `type: "enabled"`

          - `inline_agents: BetaManagedAgentsMultiagentInlineAgents`

            Whether the agent can define inline agents, which are not saved, when it spawns session threads.

            - `BetaManagedAgentsMultiagentInlineAgentsEnabled object`

              The agent can define inline agents.

              - `type: "enabled"`

            - `BetaManagedAgentsMultiagentInlineAgentsDisabled object`

              The agent cannot define inline agents.

              - `type: "disabled"`

          - `predefined_agents: array of BetaManagedAgentsAgentReference`

            Saved agents that this agent can spawn as session threads, each resolved to a specific version.

            - `type: "agent"`

            - `id: string`

            - `version: number`

              format: int32

        - `BetaManagedAgentsMultiagentSubagentsDisabled object`

          The agent cannot spawn session threads.

          - `type: "disabled"`

      - `workflows: BetaManagedAgentsMultiagentWorkflows`

        Whether the agent can start workflow runs.

        - `BetaManagedAgentsMultiagentWorkflowsEnabled object`

          The agent can start workflow runs.

          - `type: "enabled"`

          - `inline_agents: BetaManagedAgentsMultiagentInlineAgents`

            Whether a run's plan can define inline agents, which are not saved.

          - `predefined_agents: array of BetaManagedAgentsAgentReference`

            Saved agents that a run's plan can use, each resolved to a specific version.

            - `type: "agent"`

            - `id: string`

            - `version: number`

              format: int32

        - `BetaManagedAgentsMultiagentWorkflowsDisabled object`

          The agent cannot start workflow runs.

          - `type: "disabled"`

  - `name: string`

  - `skills: array of BetaManagedAgentsAnthropicSkill or BetaManagedAgentsCustomSkill`

    - `BetaManagedAgentsAnthropicSkill object`

      A resolved Anthropic-managed skill.

      - `type: "anthropic"`

      - `skill_id: string`

      - `version: string`

    - `BetaManagedAgentsCustomSkill object`

      A resolved user-created custom skill.

      - `type: "custom"`

      - `skill_id: string`

      - `version: string`

  - `system: string or null`

  - `tools: array of BetaManagedAgentsAgentToolset20260401 or BetaManagedAgentsMCPToolset or BetaManagedAgentsCustomTool`

    - `BetaManagedAgentsAgentToolset20260401 object`

      - `type: "agent_toolset_20260401"`

      - `configs: array of BetaManagedAgentsAgentToolConfig`

        - `BetaManagedAgentsBashToolConfig object`

          Configuration for the bash tool.

          - `type: "bash"`

          - `enabled: boolean`

          - `name: "bash"`

          - `permission_policy: BetaManagedAgentsAlwaysAllowPolicy or BetaManagedAgentsAlwaysAskPolicy or BetaManagedAgentsAutoPolicy`

            Permission policy for tool execution.

            - `BetaManagedAgentsAlwaysAllowPolicy object`

              Tool calls are automatically approved without user confirmation.

              - `type: "always_allow"`

            - `BetaManagedAgentsAlwaysAskPolicy object`

              Tool calls require user confirmation before execution.

              - `type: "always_ask"`

            - `BetaManagedAgentsAutoPolicy object`

              The server evaluates each tool call individually, based on the tool, its input, and the session content so far. Calls judged safe are allowed; calls judged high-risk are denied. When the server cannot reach a judgment, the call evaluates to ask or, for some causes, to deny (for example, when the organization is out of credits or has reached a spend limit).

              - `type: "auto"`

        - `BetaManagedAgentsEditToolConfig object`

          Configuration for the edit tool.

          - `type: "edit"`

          - `enabled: boolean`

          - `name: "edit"`

          - `permission_policy: BetaManagedAgentsAlwaysAllowPolicy or BetaManagedAgentsAlwaysAskPolicy or BetaManagedAgentsAutoPolicy`

            Permission policy for tool execution.

            - `BetaManagedAgentsAlwaysAllowPolicy object`

              Tool calls are automatically approved without user confirmation.

            - `BetaManagedAgentsAlwaysAskPolicy object`

              Tool calls require user confirmation before execution.

            - `BetaManagedAgentsAutoPolicy object`

              The server evaluates each tool call individually, based on the tool, its input, and the session content so far. Calls judged safe are allowed; calls judged high-risk are denied. When the server cannot reach a judgment, the call evaluates to ask or, for some causes, to deny (for example, when the organization is out of credits or has reached a spend limit).

        - `BetaManagedAgentsReadToolConfig object`

          Configuration for the read tool.

          - `type: "read"`

          - `enabled: boolean`

          - `name: "read"`

          - `permission_policy: BetaManagedAgentsAlwaysAllowPolicy or BetaManagedAgentsAlwaysAskPolicy or BetaManagedAgentsAutoPolicy`

            Permission policy for tool execution.

            - `BetaManagedAgentsAlwaysAllowPolicy object`

              Tool calls are automatically approved without user confirmation.

            - `BetaManagedAgentsAlwaysAskPolicy object`

              Tool calls require user confirmation before execution.

            - `BetaManagedAgentsAutoPolicy object`

              The server evaluates each tool call individually, based on the tool, its input, and the session content so far. Calls judged safe are allowed; calls judged high-risk are denied. When the server cannot reach a judgment, the call evaluates to ask or, for some causes, to deny (for example, when the organization is out of credits or has reached a spend limit).

        - `BetaManagedAgentsWriteToolConfig object`

          Configuration for the write tool.

          - `type: "write"`

          - `enabled: boolean`

          - `name: "write"`

          - `permission_policy: BetaManagedAgentsAlwaysAllowPolicy or BetaManagedAgentsAlwaysAskPolicy or BetaManagedAgentsAutoPolicy`

            Permission policy for tool execution.

            - `BetaManagedAgentsAlwaysAllowPolicy object`

              Tool calls are automatically approved without user confirmation.

            - `BetaManagedAgentsAlwaysAskPolicy object`

              Tool calls require user confirmation before execution.

            - `BetaManagedAgentsAutoPolicy object`

              The server evaluates each tool call individually, based on the tool, its input, and the session content so far. Calls judged safe are allowed; calls judged high-risk are denied. When the server cannot reach a judgment, the call evaluates to ask or, for some causes, to deny (for example, when the organization is out of credits or has reached a spend limit).

        - `BetaManagedAgentsGlobToolConfig object`

          Configuration for the glob tool.

          - `type: "glob"`

          - `enabled: boolean`

          - `name: "glob"`

          - `permission_policy: BetaManagedAgentsAlwaysAllowPolicy or BetaManagedAgentsAlwaysAskPolicy or BetaManagedAgentsAutoPolicy`

            Permission policy for tool execution.

            - `BetaManagedAgentsAlwaysAllowPolicy object`

              Tool calls are automatically approved without user confirmation.

            - `BetaManagedAgentsAlwaysAskPolicy object`

              Tool calls require user confirmation before execution.

            - `BetaManagedAgentsAutoPolicy object`

              The server evaluates each tool call individually, based on the tool, its input, and the session content so far. Calls judged safe are allowed; calls judged high-risk are denied. When the server cannot reach a judgment, the call evaluates to ask or, for some causes, to deny (for example, when the organization is out of credits or has reached a spend limit).

        - `BetaManagedAgentsGrepToolConfig object`

          Configuration for the grep tool.

          - `type: "grep"`

          - `enabled: boolean`

          - `name: "grep"`

          - `permission_policy: BetaManagedAgentsAlwaysAllowPolicy or BetaManagedAgentsAlwaysAskPolicy or BetaManagedAgentsAutoPolicy`

            Permission policy for tool execution.

            - `BetaManagedAgentsAlwaysAllowPolicy object`

              Tool calls are automatically approved without user confirmation.

            - `BetaManagedAgentsAlwaysAskPolicy object`

              Tool calls require user confirmation before execution.

            - `BetaManagedAgentsAutoPolicy object`

              The server evaluates each tool call individually, based on the tool, its input, and the session content so far. Calls judged safe are allowed; calls judged high-risk are denied. When the server cannot reach a judgment, the call evaluates to ask or, for some causes, to deny (for example, when the organization is out of credits or has reached a spend limit).

        - `BetaManagedAgentsWebFetchToolConfig object`

          Configuration for the `web_fetch` tool.

          - `type: "web_fetch"`

          - `enabled: boolean`

          - `name: "web_fetch"`

          - `permission_policy: BetaManagedAgentsAlwaysAllowPolicy or BetaManagedAgentsAlwaysAskPolicy or BetaManagedAgentsAutoPolicy`

            Permission policy for tool execution.

            - `BetaManagedAgentsAlwaysAllowPolicy object`

              Tool calls are automatically approved without user confirmation.

            - `BetaManagedAgentsAlwaysAskPolicy object`

              Tool calls require user confirmation before execution.

            - `BetaManagedAgentsAutoPolicy object`

              The server evaluates each tool call individually, based on the tool, its input, and the session content so far. Calls judged safe are allowed; calls judged high-risk are denied. When the server cannot reach a judgment, the call evaluates to ask or, for some causes, to deny (for example, when the organization is out of credits or has reached a spend limit).

          - `url_sources: BetaManagedAgentsWebFetchURLSources or null`

            Which sources contribute URLs the tool may fetch, always in the object form. Null when not set, which allows every source.

            - `client_tool_results: BetaManagedAgentsWebFetchURLSourceToolFilter or null`

              Which custom tools' results contribute URLs that may be fetched. Null when not set, which allows every custom tool's results.

              - `BetaManagedAgentsWebFetchURLSourceAll object`

                Every URL from this source may be fetched. This is the default.

                - `type: "all"`

              - `BetaManagedAgentsWebFetchURLSourceNone object`

                This source contributes no URLs that may be fetched.

                - `type: "none"`

              - `BetaManagedAgentsWebFetchURLSourceOnly object`

                Only the named tools' results contribute URLs that may be fetched.

                - `type: "only"`

                - `tools: array of BetaManagedAgentsWebFetchURLSourceToolReference`

                  The tools whose results contribute. Between 1 and 128 entries, each with a unique name. An empty list is rejected; use `"none"` to allow no tool's results.

                  - `type: "tool_reference"`

                    Must be `"tool_reference"`.

                  - `name: string`

                    Name of the tool. Matching is exact and case-sensitive.

                    minLength: 1, maxLength: 128

              - `BetaManagedAgentsWebFetchURLSourceExcept object`

                Every tool's results contribute URLs that may be fetched, except the named tools' results.

                - `type: "except"`

                - `tools: array of BetaManagedAgentsWebFetchURLSourceToolReference`

                  The tools whose results do not contribute. Between 1 and 128 entries, each with a unique name. An empty list is rejected; use `"all"` to allow every tool's results.

                  - `type: "tool_reference"`

                    Must be `"tool_reference"`.

                  - `name: string`

                    Name of the tool. Matching is exact and case-sensitive.

                    minLength: 1, maxLength: 128

            - `server_tool_results: BetaManagedAgentsWebFetchURLSourceToolFilter or null`

              Which of the `web_search` and `web_fetch` tools' results contribute URLs that may be fetched. Null when not set, which allows both.

            - `user_input: BetaManagedAgentsWebFetchURLSourceUserInput or null`

              Whether URLs in the text of user messages may be fetched. Null when not set, which allows them.

              - `BetaManagedAgentsWebFetchURLSourceAll object`

                Every URL from this source may be fetched. This is the default.

              - `BetaManagedAgentsWebFetchURLSourceNone object`

                This source contributes no URLs that may be fetched.

          - `allowed_domains: optional array of string`

          - `blocked_domains: optional array of string`

          - `max_content_tokens: optional number or null`

            format: int32

        - `BetaManagedAgentsWebSearchToolConfig object`

          Configuration for the `web_search` tool.

          - `type: "web_search"`

          - `enabled: boolean`

          - `name: "web_search"`

          - `permission_policy: BetaManagedAgentsAlwaysAllowPolicy or BetaManagedAgentsAlwaysAskPolicy or BetaManagedAgentsAutoPolicy`

            Permission policy for tool execution.

            - `BetaManagedAgentsAlwaysAllowPolicy object`

              Tool calls are automatically approved without user confirmation.

            - `BetaManagedAgentsAlwaysAskPolicy object`

              Tool calls require user confirmation before execution.

            - `BetaManagedAgentsAutoPolicy object`

              The server evaluates each tool call individually, based on the tool, its input, and the session content so far. Calls judged safe are allowed; calls judged high-risk are denied. When the server cannot reach a judgment, the call evaluates to ask or, for some causes, to deny (for example, when the organization is out of credits or has reached a spend limit).

          - `allowed_domains: optional array of string`

          - `blocked_domains: optional array of string`

          - `user_location: optional BetaManagedAgentsUserLocation or null`

            Approximate user location for search result localization.

            - `type: "approximate"`

              Location precision. Only `"approximate"` is supported.

            - `city: optional string or null`

              City name.

              minLength: 1, maxLength: 255

            - `country: optional string or null`

              Two-letter ISO 3166-1 country code, uppercase.

              pattern: ^[A-Z]{2}$

            - `region: optional string or null`

              Region or state name.

              minLength: 1, maxLength: 255

            - `timezone: optional string or null`

              IANA timezone identifier, e.g. `"America/Los_Angeles"`.

              minLength: 1, maxLength: 255

      - `default_config: BetaManagedAgentsAgentToolsetDefaultConfig`

        Resolved default configuration for agent tools.

        - `enabled: boolean`

        - `permission_policy: BetaManagedAgentsAlwaysAllowPolicy or BetaManagedAgentsAlwaysAskPolicy or BetaManagedAgentsAutoPolicy`

          Permission policy for tool execution.

          - `BetaManagedAgentsAlwaysAllowPolicy object`

            Tool calls are automatically approved without user confirmation.

          - `BetaManagedAgentsAlwaysAskPolicy object`

            Tool calls require user confirmation before execution.

          - `BetaManagedAgentsAutoPolicy object`

            The server evaluates each tool call individually, based on the tool, its input, and the session content so far. Calls judged safe are allowed; calls judged high-risk are denied. When the server cannot reach a judgment, the call evaluates to ask or, for some causes, to deny (for example, when the organization is out of credits or has reached a spend limit).

    - `BetaManagedAgentsMCPToolset object`

      - `type: "mcp_toolset"`

      - `configs: array of BetaManagedAgentsMCPToolConfig`

        - `enabled: boolean`

        - `name: string`

        - `permission_policy: BetaManagedAgentsAlwaysAllowPolicy or BetaManagedAgentsAlwaysAskPolicy or BetaManagedAgentsAutoPolicy`

          Permission policy for tool execution.

          - `BetaManagedAgentsAlwaysAllowPolicy object`

            Tool calls are automatically approved without user confirmation.

          - `BetaManagedAgentsAlwaysAskPolicy object`

            Tool calls require user confirmation before execution.

          - `BetaManagedAgentsAutoPolicy object`

            The server evaluates each tool call individually, based on the tool, its input, and the session content so far. Calls judged safe are allowed; calls judged high-risk are denied. When the server cannot reach a judgment, the call evaluates to ask or, for some causes, to deny (for example, when the organization is out of credits or has reached a spend limit).

      - `default_config: BetaManagedAgentsMCPToolsetDefaultConfig`

        Resolved default configuration for all tools from an MCP server.

        - `enabled: boolean`

        - `permission_policy: BetaManagedAgentsAlwaysAllowPolicy or BetaManagedAgentsAlwaysAskPolicy or BetaManagedAgentsAutoPolicy`

          Permission policy for tool execution.

          - `BetaManagedAgentsAlwaysAllowPolicy object`

            Tool calls are automatically approved without user confirmation.

          - `BetaManagedAgentsAlwaysAskPolicy object`

            Tool calls require user confirmation before execution.

          - `BetaManagedAgentsAutoPolicy object`

            The server evaluates each tool call individually, based on the tool, its input, and the session content so far. Calls judged safe are allowed; calls judged high-risk are denied. When the server cannot reach a judgment, the call evaluates to ask or, for some causes, to deny (for example, when the organization is out of credits or has reached a spend limit).

      - `mcp_server_name: string`

    - `BetaManagedAgentsCustomTool object`

      A custom tool as returned in API responses.

      - `type: "custom"`

      - `description: string`

      - `input_schema: BetaManagedAgentsCustomToolInputSchema`

        JSON Schema for custom tool input parameters.

        - `type: "object"`

        - `properties: optional map[unknown] or null`

        - `required: optional array of string or null`

      - `name: string`

      - `permission_policy: optional BetaManagedAgentsAlwaysAllowPolicy or BetaManagedAgentsAlwaysAskPolicy or BetaManagedAgentsAutoPolicy`

        Permission policy for this tool. May be absent when none was set, which is equivalent to `always_allow`.

        - `BetaManagedAgentsAlwaysAllowPolicy object`

          Tool calls are automatically approved without user confirmation.

        - `BetaManagedAgentsAlwaysAskPolicy object`

          Tool calls require user confirmation before execution.

        - `BetaManagedAgentsAutoPolicy object`

          The server evaluates each tool call individually, based on the tool, its input, and the session content so far. Calls judged safe are allowed; calls judged high-risk are denied. When the server cannot reach a judgment, the call evaluates to ask or, for some causes, to deny (for example, when the organization is out of credits or has reached a spend limit).

  - `updated_at: string`

    When the agent was last updated, as an RFC 3339 timestamp.

    format: date-time

  - `version: number`

    The agent's current version. Starts at 1 and increments when the agent is modified.

    format: int32

- `next_page: optional string or null`

  Opaque cursor for the next page. Null when there are no more results.
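
To retrieve every agent, a client can pass each response's `next_page` value back as the `page` query parameter until it is null. A minimal sketch of that loop, assuming `jq` is installed; the function name `list_all_agents` is hypothetical, and the URL and headers are copied from this page's own `curl` example.

```bash
# Hypothetical helper: print every agent as one compact JSON object per line.
# Assumes jq is available on PATH.
list_all_agents() {
  local page="" body
  while :; do
    # Request the largest documented page size; add the cursor after page one.
    set -- --data-urlencode 'limit=100'
    if [ -n "$page" ]; then
      set -- "$@" --data-urlencode "page=$page"
    fi

    # --fail makes curl exit non-zero on HTTP errors, which aborts the loop.
    body="$(curl --silent --show-error --fail --get 'https://api.anthropic.com/v1/agents' \
      -H 'anthropic-version: 2026-10-21' \
      -H 'anthropic-beta: managed-agents-2026-04-01' \
      -H "Authorization: Bearer $ANTHROPIC_API_KEY" \
      "$@")" || return 1

    printf '%s\n' "$body" | jq -c '.data[]'

    # "// empty" yields an empty string when next_page is null or absent.
    page="$(printf '%s\n' "$body" | jq -r '.next_page // empty')"
    [ -n "$page" ] || break
  done
}
```

Because the cursor is opaque, the sketch URL-encodes it and passes it through without parsing or modifying it.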

## Example

```bash
curl https://api.anthropic.com/v1/agents \
    -H 'anthropic-version: 2026-10-21' \
    -H 'anthropic-beta: managed-agents-2026-04-01' \
    -H "Authorization: Bearer $ANTHROPIC_API_KEY"
```
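
The output of this request can be piped through a filter to get one summary row per agent. The sketch below, which assumes `jq` is installed, shows how the `type` field distinguishes the `execution_identity` variants and how documented defaults might be filled in. The function name `agent_summary` and the `single-threaded` label are hypothetical.

```bash
# Hypothetical helper: read a List Agents response on stdin and print
# tab-separated rows of id, name, model, speed, principal, and multiagent mode.
agent_summary() {
  jq -r '
    .data[]
    | [
        .id,
        .name,
        .model.id,
        # speed is optional and defaults to "standard"
        (.model.speed // "standard"),
        # aws_role identities carry an ARN; otherwise print the type itself
        (if .execution_identity.type == "aws_role"
         then .execution_identity.role_arn
         else .execution_identity.type end),
        # multiagent is null for a single-threaded agent (label is illustrative)
        (.multiagent.type // "single-threaded")
      ]
    | @tsv
  '
}
```

Append `| agent_summary` to the `curl` command to use it.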

### Response (200)

```json
{
  "data": [
    {
      "id": "agent_011CZkYpogX7uDKUyvBTophP",
      "archived_at": null,
      "created_at": "2026-03-15T10:00:00Z",
      "description": "A general-purpose starter agent.",
      "execution_identity": {
        "type": "service_account"
      },
      "mcp_servers": [
        {
          "name": "example-mcp",
          "type": "url",
          "url": "https://example-server.modelcontextprotocol.io/sse"
        }
      ],
      "metadata": {
        "foo": "bar"
      },
      "model": {
        "id": "claude-opus-5-5",
        "effort": {
          "type": "low"
        },
        "inference_geo": "inference_geo",
        "speed": "standard"
      },
      "multiagent": null,
      "name": "My First Agent",
      "skills": [
        {
          "skill_id": "xlsx",
          "type": "anthropic",
          "version": "1"
        },
        {
          "skill_id": "skill_011CZkZFNu9hAbo3jZPRgTmx",
          "type": "custom",
          "version": "2"
        }
      ],
      "system": "You are a general-purpose agent that can research, write code, run commands, and use connected tools to complete the user's task end to end.",
      "tools": [
        {
          "configs": [],
          "default_config": {
            "enabled": true,
            "permission_policy": {
              "type": "always_ask"
            }
          },
          "type": "agent_toolset_20260401"
        }
      ],
      "type": "agent",
      "updated_at": "2026-03-15T10:00:00Z",
      "version": 1
    }
  ],
  "next_page": "next_page"
}
```
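
Permission policies appear in three places in a response like this one: a toolset's `default_config`, its per-tool `configs`, and directly on custom tools, where an absent policy means `always_allow`. A minimal sketch that lists all of them, assuming `jq` is installed; the function name `tool_policies` and the `(default)` label are hypothetical.

```bash
# Hypothetical helper: read a List Agents response on stdin and print
# tab-separated rows of agent id, tool source, tool name, and policy type.
tool_policies() {
  jq -r '
    .data[]
    | .id as $agent
    | .tools[]
    | if .type == "custom" then
        # An absent policy on a custom tool means always_allow.
        [$agent, "custom", .name, (.permission_policy.type // "always_allow")]
      else
        # Label MCP toolsets by server name and other toolsets by type.
        (.mcp_server_name // .type) as $source
        | ([$agent, $source, "(default)", .default_config.permission_policy.type],
           (.configs[] | [$agent, $source, .name, .permission_policy.type]))
      end
    | @tsv
  '
}
```

For the sample response, whose `configs` array is empty, this prints a single row showing the `agent_toolset_20260401` default of `always_ask`.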

## Example (Claude Platform on AWS)

```bash
curl "https://aws-external-anthropic.$AWS_REGION.api.aws/v1/agents" \
    -H 'anthropic-version: 2026-10-21' \
    -H 'anthropic-beta: managed-agents-2026-04-01' \
    --aws-sigv4 "aws:amz:$AWS_REGION:aws-external-anthropic" \
    --user "$AWS_ACCESS_KEY_ID:$AWS_SECRET_ACCESS_KEY" \
    -H "x-amz-security-token: $AWS_SESSION_TOKEN" \
    -H "anthropic-workspace-id: $ANTHROPIC_AWS_WORKSPACE_ID"
```

## Example (Google Cloud, Anthropic managed)

```bash
curl "https://claude.googleapis.com/v1/projects/$ANTHROPIC_GOOGLE_CLOUD_PROJECT/locations/global/workspaces/$ANTHROPIC_GOOGLE_CLOUD_WORKSPACE_ID/invoke/v1/agents" \
    -H 'anthropic-version: 2026-10-21' \
    -H 'anthropic-beta: managed-agents-2026-04-01' \
    -H "Authorization: Bearer $(gcloud auth application-default print-access-token)"
```