---
title: List API Keys
url: https://platform.claude.com/docs/en/api/beta/organization/api_keys/list
---

# List API Keys

**GET** `/v1/organizations/api_keys`

Returns a paginated list of the organization's API keys, optionally narrowed by the filters in the query string.

## Query parameters

- `after_id: optional string`

  ID of the object to use as a cursor for pagination. When provided, returns the page of results immediately after this object.

- `before_id: optional string`

  ID of the object to use as a cursor for pagination. When provided, returns the page of results immediately before this object.

- `created_by_user_id: optional string`

  Filter by the ID of the User who created the API key.

- `"key_types[]": optional array of BetaAPIKeyType`

  Filter by API key type. Admin API keys (`"legacy_admin"`) are listed only if you request them explicitly.

  - `"legacy_admin"`

  - `"legacy_workspace"`

  - `"service_account"`

  - `"user"`

- `limit: optional number`

  Number of items to return per page.

  Defaults to `20`. Ranges from `1` to `1000`.

  default: 20, minimum: 1, maximum: 1000

- `"principal_ids[]": optional array of string`

  Filter by the ID of the User or Service Account that the API key acts as.
  An empty value matches API keys that act as neither, that is, keys with no `principal`.

- `status: optional "active" or "archived" or "expired" or "inactive"`

  Filter by API key status.

  - `"active"`

  - `"archived"`

  - `"expired"`

  - `"inactive"`

- `workspace_id: optional string`

  Filter by Workspace ID.
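
The sketch below shows one way to combine these filters with `curl`. It assumes that array parameters such as `key_types[]` are sent by repeating the parameter once per value, and that an empty `principal_ids[]` value is sent as `principal_ids[]=`. The function names are hypothetical; the URL and headers are the ones used on this page.

```bash
# Hypothetical helper: sends the GET request and forwards extra curl arguments.
# --get moves --data-urlencode values into the query string, and --globoff
# stops curl from treating [] in the URL as a glob pattern.
list_api_keys() {
  curl --silent --show-error --fail --get --globoff \
    https://api.anthropic.com/v1/organizations/api_keys \
    -H 'anthropic-version: 2026-10-21' \
    -H "Authorization: Bearer $ANTHROPIC_API_KEY" \
    "$@"
}

# Hypothetical helper: active User and Service Account keys in one Workspace.
# Assumption: array filters are sent by repeating the parameter.
list_active_principal_keys() {
  list_api_keys \
    --data-urlencode "workspace_id=$1" \
    --data-urlencode 'status=active' \
    --data-urlencode 'key_types[]=user' \
    --data-urlencode 'key_types[]=service_account'
}

# Hypothetical helper: keys with no principal, asking for Admin keys explicitly.
# Assumption: "principal_ids[]=" is how the empty value is expressed.
list_keys_without_principal() {
  list_api_keys \
    --data-urlencode 'principal_ids[]=' \
    --data-urlencode 'key_types[]=legacy_workspace' \
    --data-urlencode 'key_types[]=legacy_admin'
}
```

For example, `list_active_principal_keys wrkspc_01AbCdEfGhJkLmNpQrStUvWx` requests the first page for that Workspace, using the default `limit` of `20`.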

## Headers

- `"anthropic-version": optional string`

  The version of the Claude API you want to use.

  See [versioning and version history](https://platform.claude.com/docs/en/api/versioning?sdk=http) for details.

## Returns

- `data: array of BetaAPIKey`

  - `type: "api_key"`

    Object type.

    For API keys, this is always `"api_key"`.

    default: api_key

  - `id: string`

    ID of the API key.

  - `created_at: string`

    RFC 3339 datetime string indicating when the API key was created.

    format: date-time

  - `created_by: BetaAPIKeyCreatedBy or null`

    The ID and type of the actor that created the API key, or `null` when the
    creator is not recorded (legacy, workload-identity-federated, or
    system-created keys).

    - `type: "service_account" or "user"`

      Type of the actor that created the API key.

      - `"service_account"`

      - `"user"`

    - `id: string`

      ID of the actor that created the API key.

  - `expires_at: string or null`

    RFC 3339 datetime string indicating when the API key expires, or `null` if it never expires.

    format: date-time

  - `key_type: BetaAPIKeyType`

    Type of the API key.

    - `"user"` or `"service_account"`: acts as the user or service account in `principal`.
    - `"legacy_workspace"`: has a Workspace and no `principal`.
    - `"legacy_admin"`: an Admin API key, which has no Workspace and no `principal`.

    No type will ever need more data, because `principal` and `scope` hold it.

    - `"legacy_admin"`

    - `"legacy_workspace"`

    - `"service_account"`

    - `"user"`

  - `name: string`

    Name of the API key.

  - `partial_key_hint: string or null`

    Partially redacted hint for the API key.

  - `principal: BetaAPIKeyUserActor or BetaAPIKeyServiceAccountActor or null`

    The principal the API key acts as (a User or a Service Account), or `null` if the API key is not bound to a principal.

    - `BetaAPIKeyUserActor object`

      - `type: "user_actor"`

        Principal type. Always `"user_actor"` for a User.

        default: user_actor

      - `user_id: string`

        ID of the User the API key acts as.

    - `BetaAPIKeyServiceAccountActor object`

      - `type: "service_account_actor"`

        Principal type. Always `"service_account_actor"` for a Service Account.

        default: service_account_actor

      - `service_account_id: string`

        ID of the Service Account the API key acts as.

  - `scope: BetaAPIKeyOrganizationScope or BetaAPIKeyWorkspaceScope`

    Where the API key belongs. For a key in a Workspace, this is `{"type": "workspace", "workspace_id": "wrkspc_..."}`, with the Workspace's real ID even when it is the organization's default Workspace. For an Admin API key, or a principal-bound API key that has no Workspace, this is `{"type": "organization"}`.

    - `BetaAPIKeyOrganizationScope object`

      - `type: "organization"`

        Scope type. Always `"organization"`: the API key has no Workspace. Only a principal-bound API key or an Admin API key can have this scope.

        default: organization

    - `BetaAPIKeyWorkspaceScope object`

      - `type: "workspace"`

        Scope type. Always `"workspace"`: the API key belongs to one Workspace.

        default: workspace

      - `workspace_id: string`

        ID of the Workspace the API key belongs to, including when it is the organization's default Workspace.

  - `status: "active" or "archived" or "expired" or "inactive"`

    Status of the API key.

    - `"active"`

    - `"archived"`

    - `"expired"`

    - `"inactive"`

- `first_id: string or null`

  First ID in the `data` list. Can be used as the `before_id` for the previous page.

- `has_more: boolean`

  Indicates whether there are more results in the requested page direction.

- `last_id: string or null`

  Last ID in the `data` list. Can be used as the `after_id` for the next page.
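
Together, `has_more` and `last_id` support forward cursor pagination: pass each page's `last_id` as the next request's `after_id` until `has_more` is `false`. A minimal sketch follows, assuming `jq` is installed; the function name `list_all_key_ids` is hypothetical.

```bash
# Hypothetical helper: prints every API key ID, one per line, paging forward.
# Assumption: jq is available to parse the JSON response.
list_all_key_ids() {
  local cursor="" page=""
  while :; do
    # after_id is omitted on the first request and set on every later one.
    page="$(curl --silent --show-error --fail --get \
      https://api.anthropic.com/v1/organizations/api_keys \
      -H 'anthropic-version: 2026-10-21' \
      -H "Authorization: Bearer $ANTHROPIC_API_KEY" \
      --data-urlencode 'limit=1000' \
      ${cursor:+--data-urlencode "after_id=$cursor"})" || return 1

    printf '%s' "$page" | jq -r '.data[].id'

    # Stop when the server reports no further pages in this direction.
    [ "$(printf '%s' "$page" | jq -r '.has_more')" = "true" ] || break

    # last_id may be null, so stop rather than loop without a cursor.
    cursor="$(printf '%s' "$page" | jq -r '.last_id // empty')"
    [ -n "$cursor" ] || break
  done
}
```

Using the maximum `limit` of `1000` keeps the number of requests low. Because the request sets no `key_types[]` filter, Admin API keys are not included. Paging backward would work the same way with `first_id` and `before_id`.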

## Example

```bash
# Fetch the first page (default limit of 20); requires ANTHROPIC_API_KEY to be set.
curl https://api.anthropic.com/v1/organizations/api_keys \
    -H 'anthropic-version: 2026-10-21' \
    -H "Authorization: Bearer $ANTHROPIC_API_KEY"
```

### Response (200)

```json
{
  "data": [
    {
      "id": "apikey_01BcDeFgHjKmNpQrStUvWxYz",
      "created_at": "2024-10-30T23:58:27.427722Z",
      "created_by": {
        "id": "user_01WxYzAbCdEfGhJkMnPqRsTu",
        "type": "user"
      },
      "expires_at": "2024-10-30T23:58:27.427722Z",
      "key_type": "user",
      "name": "Developer Key",
      "partial_key_hint": "sk-ant-api03-R2D...igAA",
      "principal": {
        "type": "user_actor",
        "user_id": "user_01WxYzAbCdEfGhJkMnPqRsTu"
      },
      "scope": {
        "type": "workspace",
        "workspace_id": "wrkspc_01AbCdEfGhJkLmNpQrStUvWx"
      },
      "status": "active",
      "type": "api_key"
    }
  ],
  "first_id": "first_id",
  "has_more": true,
  "last_id": "last_id"
}
```
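
Because `principal` and `scope` change shape with their `type`, and `principal` and `expires_at` can be `null`, a client has to branch on those cases. The sketch below shows one way to flatten a response into tab-separated rows, assuming `jq` is installed. The function name `summarize_keys` and the placeholder labels `none` and `never` are illustrative choices, not API values.

```bash
# Hypothetical helper: reads one response page on stdin and prints
# id, key_type, principal ID, scope, and expiry as tab-separated columns.
# Assumption: jq is available. The labels "none" and "never" are illustrative.
summarize_keys() {
  jq -r '
    .data[]
    | [
        .id,
        .key_type,
        # principal is null, a user_actor, or a service_account_actor
        (if .principal == null then "none"
         elif .principal.type == "user_actor" then .principal.user_id
         else .principal.service_account_id
         end),
        # only a workspace scope carries a workspace_id
        (if .scope.type == "workspace" then .scope.workspace_id
         else "organization"
         end),
        # a null expires_at means the key never expires
        (.expires_at // "never")
      ]
    | @tsv
  '
}
```

Piping the output of the `curl` request into `summarize_keys` prints one row per key. Branching on the `type` fields, rather than probing for whichever ID field is present, follows the documented object shapes.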