---
title: List Bundle Credentials
url: https://platform.claude.com/docs/en/api/beta/organization/claude_tag/bundles/credentials/list
---

# List Bundle Credentials

**GET** `/v1/organizations/claude_tag/bundles/{bundle_id}/credentials`

List the credentials a Bundle holds, newest first by `created_at`. Secret values are never returned.

## Path parameters

- `bundle_id: string`

  The Bundle's identifier, starting with `capp_`.

## Query parameters

- `limit: optional number`

  Number of items to return per page, between 1 and 100. Defaults to 20.

  format: int32, maximum: 100

- `page: optional string`

  Opaque cursor from a previous response's `next_page`.
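
The `limit` and `page` parameters combine with the response's `next_page` field to walk a Bundle's full credential list. The following is a minimal sketch of that loop, assuming `curl` and `jq` are installed and `ANTHROPIC_API_KEY` is set. The function name `list_bundle_credentials` is hypothetical; the URL and headers are the ones this page documents.

```bash
# Hypothetical helper: print every credential in a Bundle, one JSON object per line.
# Assumes curl and jq are installed and ANTHROPIC_API_KEY is set.
list_bundle_credentials() {
  local bundle_id="$1" limit="${2:-20}" page="" body

  # The endpoint accepts a limit between 1 and 100.
  if [ "$limit" -lt 1 ] || [ "$limit" -gt 100 ]; then
    echo "limit must be between 1 and 100" >&2
    return 2
  fi

  while :; do
    # -G sends the --data-urlencode pairs as the query string of a GET request.
    # The page parameter is added only once a cursor is known.
    body=$(curl -fsS -G \
      "https://api.anthropic.com/v1/organizations/claude_tag/bundles/$bundle_id/credentials" \
      --data-urlencode "limit=$limit" \
      ${page:+--data-urlencode "page=$page"} \
      -H 'anthropic-version: 2026-10-21' \
      -H 'anthropic-beta: experimental-claude-tag-2026-10-21' \
      -H "Authorization: Bearer $ANTHROPIC_API_KEY") || return 1

    printf '%s\n' "$body" | jq -c '.data[]'

    # next_page is null on the last page, which becomes an empty string here.
    page=$(printf '%s\n' "$body" | jq -r '.next_page // empty')
    [ -n "$page" ] || break
  done
}
```

For example, `list_bundle_credentials "$BUNDLE_ID" 100` requests pages of up to 100 items. The cursor is opaque, so the sketch passes it back URL-encoded and otherwise unchanged.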

## Headers

- `"anthropic-version": optional string`

  The version of the Claude API you want to use.

  Read more about [versioning and our version history](https://platform.claude.com/docs/en/api/versioning?sdk=http).

- `"anthropic-beta": optional array of AnthropicBeta`

  This endpoint is in beta: requests must send `experimental-claude-tag-2026-10-21` in this header.

  - `string`

  - `"computer-use-2024-10-22"`

  - `"computer-use-2025-01-24"`

  - `"output-128k-2025-02-19"`

  - `"mcp-client-2025-04-04"`

  - `"mcp-client-2025-11-20"`

  - `"dev-full-thinking-2025-05-14"`

  - `"interleaved-thinking-2025-05-14"`

  - `"code-execution-2025-05-22"`

  - `"context-1m-2025-08-07"`

  - `"context-management-2025-06-27"`

  - `"model-context-window-exceeded-2025-08-26"`

  - `"fast-mode-2026-02-01"`

  - `"output-300k-2026-03-24"`

  - `"user-profiles-2026-03-24"`

  - `"user-profiles-2026-08-18"`

  - `"user-profiles-2026-09-04"`

  - `"advisor-tool-2026-03-01"`

  - `"managed-agents-2026-04-01"`

  - `"dreaming-2026-04-21"`

  - `"thinking-token-count-2026-05-13"`

  - `"server-side-fallback-2026-06-01"`

  - `"server-side-fallback-2026-07-01"`

  - `"fallback-credit-2026-06-01"`

  - `"fallback-credit-2026-07-01"`

  - `"agent-memory-2026-07-22"`

  - `"mid-conversation-tool-changes-2026-07-01"`

  - `"compact-2026-01-12"`

  - `"computer-use-2025-11-24"`

  - `"mcp-tunnels-2026-06-22"`

  - `"structured-outputs-2025-11-13"`

  - `"task-budgets-2026-03-13"`

  - `"thinking-display-updates-2026-08-18"`

  - `"mid-conversation-output-config-2026-07-01"`

  - `"thinking-binding-controls-2026-08-01"`

  - `"mid-conversation-system-clear-at-2026-08-21"`

  - `"compact-2026-09-04"`

  - `"inline-tools-2026-09-15"`

  - `"mcp-client-2026-09-15"`

  - `"ce-plugins-2026-09-01"`

  - `"spend-limit-reads-2026-09-26"`

  - `"telemetry-destinations-2026-08-11"`

  - `"webhooks-2026-10-07"`

  - `"admin-user-sign-out-2026-10-08"`

  - `"message-threads-2026-08-12"`

  - `"analytics-usage-cost-2026-08-24"`

  - `"experimental-claude-tag-2026-10-21"`

  - `"admin-ip-allowlist-2026-10-22"`

  - `"ce-claude-code-managed-settings-2026-10-06"`

  - `"ce-connectors-2026-09-16"`

  - `"ce-project-tags-2026-10-09"`

  - `"efs-2026-10-01"`

  - `"google-managed-data-controls-2026-09-01"`

  - `"mcp-client-2026-11-21"`

  - `"platform-efs-attestation-2026-11-05"`

  - `"resumption-2026-10-08"`

  - `"thinking-display-titles-2026-12-01"`

  - `"user-profiles-billing-2026-10-01"`

## Returns

- `data: array of BetaClaudeTagBundleCredential`

  Credentials on this page, newest first.

  - `type: "bundle_credential"`

  - `id: string`

    The credential's identifier. Starts with `apc_`.

  - `allowed_hosts: array of string`

    The hosts the credential is sent to. Each entry is either a hostname or `*.` followed by a domain. A `*.` entry covers the hosts under that domain but not the domain itself. Never empty.

  - `auth: BetaClaudeTagBundleCredentialAuth`

    How the credential authenticates.

    - `BetaClaudeTagBundleCredentialBearerAuth object`

      The credential sends fixed headers.

      - `type: "bearer"`

      - `headers: array of BetaClaudeTagBundleCredentialHeader`

        The headers the credential sends. Their values are never returned.

        - `name: string`

          The header's name.

    - `BetaClaudeTagBundleCredentialBasicAuth object`

      The credential sends a username and password using HTTP Basic authentication. Neither is returned.

      - `type: "basic"`

    - `BetaClaudeTagBundleCredentialAnthropicOIDCAuth object`

      A credential of type `anthropic_oidc`, which is managed in claude.ai.

      - `type: "anthropic_oidc"`

    - `BetaClaudeTagBundleCredentialAWSSigV4Auth object`

      A credential of type `aws_sigv4`, which is managed in claude.ai.

      - `type: "aws_sigv4"`

    - `BetaClaudeTagBundleCredentialBodyParamAuth object`

      A credential of type `body_param`, which is managed in claude.ai.

      - `type: "body_param"`

    - `BetaClaudeTagBundleCredentialGCPServiceAccountKeyAuth object`

      An access token that Claude Tag obtains using a Google Cloud service-account key.

      - `type: "gcp_service_account_key"`

      - `scope: string`

        The scope of the credential's access tokens.

      - `subject: string or null`

        The email address of the Google Workspace user the credential acts as. Null when it acts as the service account itself.

    - `BetaClaudeTagBundleCredentialMCPOAuthAuth object`

      A credential of type `mcp_oauth`, which is managed in claude.ai.

      - `type: "mcp_oauth"`

    - `BetaClaudeTagBundleCredentialOAuth2AuthorizationCodeAuth object`

      A credential of type `oauth2_authorization_code`, which is managed in claude.ai.

      - `type: "oauth2_authorization_code"`

    - `BetaClaudeTagBundleCredentialOAuth2ClientCredentialsAuth object`

      A credential of type `oauth2_client_credentials`, which is managed in claude.ai.

      - `type: "oauth2_client_credentials"`

    - `BetaClaudeTagBundleCredentialOAuth2JWTBearerAuth object`

      An access token that Claude Tag obtains using a signed JWT (RFC 7523).

      - `type: "oauth2_jwt_bearer"`

      - `audience: string`

        The JWT's `aud` claim.

      - `issuer: string`

        The JWT's `iss` claim.

      - `jwt_lifetime_seconds: number`

        How long each JWT is valid, in seconds.

        format: int32

      - `scope: string or null`

        The JWT's `scope` claim. Null when it has none.

      - `subject: string or null`

        The JWT's `sub` claim. Null when it has none.

      - `token_endpoint: string`

        The URL that exchanges the JWT for an access token.

    - `BetaClaudeTagBundleCredentialGCPIAPAuth object`

      A credential of type `gcp_iap`, which is managed in claude.ai.

      - `type: "gcp_iap"`

  - `bundle_id: string`

    The Bundle's identifier. Starts with `capp_`.

  - `created_at: string`

    Time the credential was created.

    format: date-time

  - `display_name: string`

    The credential's name. Always set.

  - `last_used_at: string or null`

    Time the credential was last sent. Null if it has never been sent. This value can lag behind the most recent use.

    format: date-time

  - `path_prefixes: array of string or null`

    The prefixes of the paths the credential is sent to. Empty when every path is allowed. Null when `read_only` is true.

  - `read_only: boolean`

    True when this API cannot update or delete the credential. A person must change it in claude.ai instead.

  - `updated_at: string`

    Time of the last change to the credential.

    format: date-time

- `next_page: string or null`

  Cursor for the next page. Null on the last page.
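
The `allowed_hosts` and `path_prefixes` fields describe where a credential is sent. The following is a minimal sketch of those matching rules for local checks, not the service's own logic. The function names `host_allowed` and `path_allowed` are hypothetical. Wildcards match subdomains at any depth, and paths match on plain string prefixes.

```bash
# Hypothetical helper: succeed if host $1 matches any allowed_hosts entry in $2 onward.
# "*." covers subdomains at any depth.
host_allowed() {
  local host="$1" entry suffix
  shift
  for entry in "$@"; do
    case "$entry" in
      \*.*)
        # Drop the leading "*", so "*.example.com" becomes ".example.com".
        suffix="${entry#?}"
        # "?*" needs at least one character before the dot, so the bare domain fails.
        case "$host" in ?*"$suffix") return 0 ;; esac
        ;;
      *)
        if [ "$host" = "$entry" ]; then return 0; fi
        ;;
    esac
  done
  return 1
}

# Hypothetical helper: succeed if path $1 starts with any path_prefixes entry in $2 onward.
# Uses a plain string prefix comparison.
path_allowed() {
  local req_path="$1" prefix
  shift
  # An empty path_prefixes array allows every path.
  if [ "$#" -eq 0 ]; then return 0; fi
  for prefix in "$@"; do
    case "$req_path" in "$prefix"*) return 0 ;; esac
  done
  return 1
}
```

For example, `host_allowed api.example.com '*.example.com'` succeeds and `host_allowed example.com '*.example.com'` fails. A null `path_prefixes` is not the same as an empty array, so `path_allowed` does not apply to credentials where `read_only` is true.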

## Errors

Any method can also return the general [HTTP errors](https://platform.claude.com/docs/en/api/errors?sdk=http).

Each code below is the value of `error.details.error_code` in the response body.

- `api_key_scope_missing` (HTTP status 403)

  The API key lacks the scope the request needs: `read:claude_tag` for a read, `write:claude_tag` for a change.

- `claude_tag_writes_not_enabled` (HTTP status 403)

  Changes through the Claude Tag API are not enabled for the organization.

- `compliance_configuration_restricted` (HTTP status 403)

  The organization's compliance configuration does not let Claude Tag store anything new.

- `organization_level_scoped_api_key_required` (HTTP status 403)

  The credential used to authenticate the request is not a scoped API key bound at the organization level.
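
All four codes share HTTP status 403, so a client has to read `error.details.error_code` to tell them apart. The following is a minimal sketch, assuming `jq` is installed. The function names and the wording of the messages are hypothetical.

```bash
# Hypothetical helper: print a short message for an error code.
# Returns 1 for a code that is not one of the four documented ones.
describe_error_code() {
  case "$1" in
    api_key_scope_missing)
      echo "The API key lacks the required scope (read:claude_tag for a read)." ;;
    claude_tag_writes_not_enabled)
      echo "Claude Tag API changes are not enabled for the organization." ;;
    compliance_configuration_restricted)
      echo "The compliance configuration blocks Claude Tag from storing anything new." ;;
    organization_level_scoped_api_key_required)
      echo "Use a scoped API key bound at the organization level." ;;
    *)
      echo "Unrecognized error code: ${1:-none}"
      return 1 ;;
  esac
}

# Hypothetical helper: read an error response body on stdin and describe it.
# Assumes jq is installed; a body without error_code yields an empty code.
describe_error_body() {
  describe_error_code "$(jq -r '.error.details.error_code // empty')"
}
```

The fallback branch covers responses that carry none of these codes, such as the general HTTP errors. Omit curl's `-f` flag when fetching a body to inspect, because `-f` suppresses the response body on HTTP errors.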

## Example

```bash
curl "https://api.anthropic.com/v1/organizations/claude_tag/bundles/$BUNDLE_ID/credentials" \
    -H 'anthropic-version: 2026-10-21' \
    -H 'anthropic-beta: experimental-claude-tag-2026-10-21' \
    -H "Authorization: Bearer $ANTHROPIC_API_KEY"
```

### Response (200)

```json
{
  "data": [
    {
      "id": "apc_01SvpyRQK3nN6eH9uhRA7n1q",
      "allowed_hosts": [
        "api.example.com"
      ],
      "auth": {
        "headers": [
          {
            "name": "Authorization"
          }
        ],
        "type": "bearer"
      },
      "bundle_id": "capp_011CZkZjLP1cWxj5EtMmdgbq",
      "created_at": "2026-12-09T18:00:00Z",
      "display_name": "Internal billing API",
      "last_used_at": null,
      "path_prefixes": [
        "/api/v1/"
      ],
      "read_only": false,
      "type": "bundle_credential",
      "updated_at": "2026-12-09T18:00:00Z"
    }
  ],
  "next_page": "next_page"
}
```
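
A response in this shape can be reduced to one line per credential, which is easier to scan. The following is a minimal sketch, assuming `jq` is installed. The function names and the `never` placeholder for a null `last_used_at` are hypothetical choices.

```bash
# Hypothetical helper: read one response page on stdin and print tab-separated
# id, auth type, display name, and last use. Assumes jq is installed.
summarize_credentials() {
  jq -r '.data[]
    | [.id, .auth.type, .display_name, (.last_used_at // "never")]
    | @tsv'
}

# Hypothetical helper: print the ids this API can update or delete
# (those where read_only is false).
editable_credential_ids() {
  jq -r '.data[] | select(.read_only | not) | .id'
}
```

Pipe the output of the `curl` request into either function. Because `last_used_at` can lag behind the most recent use, treat it as a hint rather than proof that a credential is idle.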