---
title: List Bundle Domains
url: https://platform.claude.com/docs/en/api/beta/organization/claude_tag/bundles/domains/list
---

# List Bundle Domains

**GET** `/v1/organizations/claude_tag/bundles/{bundle_id}/domains`

List the hosts that a Bundle allows or blocks, newest first by `created_at`.

## Path parameters

- `bundle_id: string`

  The Bundle's identifier. Starts with `capp_`.

## Query parameters

- `limit: optional number`

  Number of items to return per page, between 1 and 100. Defaults to 20.

  format: int32, minimum: 1, maximum: 100

- `page: optional string`

  Opaque cursor from a previous response's `next_page`. Omit it to fetch the first page.
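
A minimal sketch of passing both query parameters with `curl`. The function name `list_domains_page` is hypothetical, and the sketch assumes `ANTHROPIC_API_KEY` is set in the environment. The URL and headers are the ones used in this page's example request.

```bash
# Hypothetical helper: fetch one page of Bundle Domains.
# Usage: list_domains_page BUNDLE_ID [LIMIT] [CURSOR]
# Assumes ANTHROPIC_API_KEY is set in the environment.
list_domains_page() {
  local bundle_id="$1" limit="${2:-20}" cursor="${3:-}"

  # Reject a limit that is not an integer between 1 and 100.
  case $limit in
    *[!0-9]*) echo "limit must be an integer" >&2; return 2 ;;
  esac
  if [ "$limit" -lt 1 ] || [ "$limit" -gt 100 ]; then
    echo "limit must be between 1 and 100" >&2
    return 2
  fi

  # Collect the query arguments; send `page` only when a cursor was given.
  set -- --data-urlencode "limit=$limit"
  if [ -n "$cursor" ]; then
    set -- "$@" --data-urlencode "page=$cursor"
  fi

  # --get moves the URL-encoded data into the query string of a GET request.
  curl --silent --show-error --get "$@" \
    "https://api.anthropic.com/v1/organizations/claude_tag/bundles/$bundle_id/domains" \
    -H 'anthropic-version: 2026-10-21' \
    -H 'anthropic-beta: experimental-claude-tag-2026-10-21' \
    -H "Authorization: Bearer $ANTHROPIC_API_KEY"
}
```

For example, `list_domains_page "$BUNDLE_ID" 50` requests the first 50 items. The cursor is opaque, so the sketch URL-encodes it rather than assuming it is safe to place in a URL as-is.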

## Headers

- `"anthropic-version": optional string`

  The version of the Claude API you want to use.

  Read more about [versioning and our version history](https://platform.claude.com/docs/en/api/versioning?sdk=http).

- `"anthropic-beta": optional array of AnthropicBeta`

  This endpoint is in beta. Although the header is typed as optional, requests to this endpoint must include `experimental-claude-tag-2026-10-21` in it.

  - `string`

  - `"computer-use-2024-10-22"`

  - `"computer-use-2025-01-24"`

  - `"output-128k-2025-02-19"`

  - `"mcp-client-2025-04-04"`

  - `"mcp-client-2025-11-20"`

  - `"dev-full-thinking-2025-05-14"`

  - `"interleaved-thinking-2025-05-14"`

  - `"code-execution-2025-05-22"`

  - `"context-1m-2025-08-07"`

  - `"context-management-2025-06-27"`

  - `"model-context-window-exceeded-2025-08-26"`

  - `"fast-mode-2026-02-01"`

  - `"output-300k-2026-03-24"`

  - `"user-profiles-2026-03-24"`

  - `"user-profiles-2026-08-18"`

  - `"user-profiles-2026-09-04"`

  - `"advisor-tool-2026-03-01"`

  - `"managed-agents-2026-04-01"`

  - `"dreaming-2026-04-21"`

  - `"thinking-token-count-2026-05-13"`

  - `"server-side-fallback-2026-06-01"`

  - `"server-side-fallback-2026-07-01"`

  - `"fallback-credit-2026-06-01"`

  - `"fallback-credit-2026-07-01"`

  - `"agent-memory-2026-07-22"`

  - `"mid-conversation-tool-changes-2026-07-01"`

  - `"compact-2026-01-12"`

  - `"computer-use-2025-11-24"`

  - `"mcp-tunnels-2026-06-22"`

  - `"structured-outputs-2025-11-13"`

  - `"task-budgets-2026-03-13"`

  - `"thinking-display-updates-2026-08-18"`

  - `"mid-conversation-output-config-2026-07-01"`

  - `"thinking-binding-controls-2026-08-01"`

  - `"mid-conversation-system-clear-at-2026-08-21"`

  - `"compact-2026-09-04"`

  - `"inline-tools-2026-09-15"`

  - `"mcp-client-2026-09-15"`

  - `"ce-plugins-2026-09-01"`

  - `"spend-limit-reads-2026-09-26"`

  - `"telemetry-destinations-2026-08-11"`

  - `"webhooks-2026-10-07"`

  - `"admin-user-sign-out-2026-10-08"`

  - `"message-threads-2026-08-12"`

  - `"analytics-usage-cost-2026-08-24"`

  - `"experimental-claude-tag-2026-10-21"`

  - `"admin-ip-allowlist-2026-10-22"`

  - `"ce-claude-code-managed-settings-2026-10-06"`

  - `"ce-connectors-2026-09-16"`

  - `"ce-project-tags-2026-10-09"`

  - `"efs-2026-10-01"`

  - `"google-managed-data-controls-2026-09-01"`

  - `"mcp-client-2026-11-21"`

  - `"platform-efs-attestation-2026-11-05"`

  - `"resumption-2026-10-08"`

  - `"thinking-display-titles-2026-12-01"`

  - `"user-profiles-billing-2026-10-01"`
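
Because the header holds an array, a request may need to carry other values alongside the required one. A minimal sketch, assuming multiple values are sent as a comma-separated list in a single header; the function name `beta_header` is hypothetical.

```bash
# Hypothetical helper: print an anthropic-beta header that always starts
# with the value this endpoint requires, followed by any extra values.
# Assumption: multiple values are joined with commas.
beta_header() {
  local value='experimental-claude-tag-2026-10-21' extra
  for extra in "$@"; do
    value="$value,$extra"
  done
  printf 'anthropic-beta: %s\n' "$value"
}

beta_header
# prints: anthropic-beta: experimental-claude-tag-2026-10-21
```

The output can be passed straight to `curl`, as in `-H "$(beta_header)"`.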

## Returns

- `data: array of BetaClaudeTagBundleDomain`

  Bundle Domains on this page, newest first.

  - `type: "bundle_domain"`

  - `id: string`

    The Bundle Domain's identifier. Starts with `apr_`.

  - `action: BetaClaudeTagBundleDomainAction`

    What happens to the requests that `match` covers.

    - `BetaClaudeTagBundleDomainAllow object`

      Let the requests through.

      - `type: "allow"`

    - `BetaClaudeTagBundleDomainBlock object`

      Refuse the requests.

      - `type: "block"`

  - `bundle_id: string`

    The Bundle's identifier. Starts with `capp_`.

  - `created_at: string`

    Time the Bundle Domain was created.

    format: date-time

  - `match: BetaClaudeTagBundleDomainMatch`

    The requests that the Bundle Domain covers.

    - `condition: string or null`

      A CEL (Common Expression Language) expression that the requests must also satisfy. Null when there is none. This API cannot set it.

    - `hosts: array of string`

      The hosts covered. Each entry is either a hostname or `*.` followed by a domain; the `*.` form covers the hosts under that domain but not the domain itself. `["*"]` covers every host. Never empty.

    - `methods: array of BetaClaudeTagBundleDomainMethod or null`

      The HTTP methods covered. Null covers every method.

      - `"GET"`

      - `"HEAD"`

      - `"POST"`

      - `"PUT"`

      - `"PATCH"`

      - `"DELETE"`

      - `"OPTIONS"`

    - `path_patterns: array of string or null`

      RE2 regular expressions for the paths covered. Null covers every path.

    - `ports: array of number or null`

      The ports covered. Null covers every port.

  - `read_only: boolean`

    True when this API cannot update or delete the Bundle Domain.

  - `updated_at: string`

    Time of the last change to the Bundle Domain.

    format: date-time

- `next_page: string or null`

  Cursor for the next page; pass it as the `page` query parameter. Null on the last page.
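
The `match` rules can be sketched locally to show which requests a Bundle Domain would cover. This is an illustration, not the service's implementation. All function names are hypothetical, and the sketch assumes that every field must match, that `*.` covers subdomains at any depth, and that path patterns are searched rather than fully matched. It substitutes `grep -E` (POSIX extended regular expressions) for RE2 and ignores `condition`. The field values come from this page's example response.

```bash
# Hypothetical helper: does HOST fall under one `hosts` ENTRY?
host_matches() {
  local entry="$1" host="$2" domain
  case $entry in
    '*') return 0 ;;  # covers every host
    '*.'*)
      domain=${entry#??}  # drop the leading "*."
      # Assumption: any depth of subdomain matches; the bare domain does not.
      case $host in
        ?*."$domain") return 0 ;;
        *) return 1 ;;
      esac
      ;;
    *) [ "$host" = "$entry" ] ;;  # a plain hostname entry
  esac
}

# Hypothetical helper: is VALUE in a space-separated LIST? "null" covers everything.
value_matches() {
  case " $1 " in
    ' null '|*" $2 "*) return 0 ;;
    *) return 1 ;;
  esac
}

# Hypothetical helper: covers_request HOST METHOD PATH PORT
# Assumption: all fields must match. grep -E stands in for RE2.
covers_request() {
  host_matches 'example.com' "$1" &&
    value_matches 'GET HEAD OPTIONS' "$2" &&
    printf '%s\n' "$3" | grep -Eq -- '^/docs(/|$)' &&
    value_matches '443' "$4"
}

covers_request example.com GET /docs/intro 443 && echo covered       # prints: covered
covers_request example.com POST /docs/intro 443 || echo not covered  # prints: not covered
```

Under these rules, covering both a domain and its subdomains takes two entries, such as `example.com` and `*.example.com`.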

## Errors

Each code below is the value of `error.details.error_code` in the response body.

In addition to these codes, any method can return the general [HTTP errors](https://platform.claude.com/docs/en/api/errors?sdk=http).

- `api_key_scope_missing` (HTTP status 403)

  The API key lacks the scope the request needs: `read:claude_tag` for a read, `write:claude_tag` for a change.

- `claude_tag_writes_not_enabled` (HTTP status 403)

  Changes through the Claude Tag API are not enabled for the organization.

- `compliance_configuration_restricted` (HTTP status 403)

  The organization's compliance configuration does not let Claude Tag store anything new.

- `organization_level_scoped_api_key_required` (HTTP status 403)

  The credential is not a scoped API key that is bound at the organization level.
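
All four codes share HTTP status 403, so a client has to read `error.details.error_code` to tell them apart. A minimal sketch: the function name `explain_error`, the hint wording, and the trimmed sample body are hypothetical, and `sed` stands in for a real JSON parser.

```bash
# Hypothetical helper: print a hint for the error_code found in a response body.
explain_error() {
  local code
  # Assumption: "error_code" appears once, with its value on the same line.
  code=$(printf '%s\n' "$1" | sed -n 's/.*"error_code": *"\([^"]*\)".*/\1/p')
  case $code in
    api_key_scope_missing)
      echo 'The key needs read:claude_tag to read or write:claude_tag to change.' ;;
    claude_tag_writes_not_enabled)
      echo 'Changes through the API are not enabled for the organization.' ;;
    compliance_configuration_restricted)
      echo 'The compliance configuration blocks storing anything new.' ;;
    organization_level_scoped_api_key_required)
      echo 'Use a scoped API key bound at the organization level.' ;;
    *)
      echo 'See the general HTTP errors.' ;;
  esac
}

# Hypothetical body, trimmed to the one field this sketch reads.
explain_error '{"error":{"details":{"error_code":"api_key_scope_missing"}}}'
# prints: The key needs read:claude_tag to read or write:claude_tag to change.
```

Listing Bundle Domains is a read, so the scope this request needs is `read:claude_tag`.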

## Example

```bash
# Set BUNDLE_ID (starts with capp_) and ANTHROPIC_API_KEY before running.
curl "https://api.anthropic.com/v1/organizations/claude_tag/bundles/$BUNDLE_ID/domains" \
    -H 'anthropic-version: 2026-10-21' \
    -H 'anthropic-beta: experimental-claude-tag-2026-10-21' \
    -H "Authorization: Bearer $ANTHROPIC_API_KEY"
```

### Response (200)

```json
{
  "data": [
    {
      "id": "apr_01SvpyRQK3nN6eH9uhRA7n1q",
      "action": {
        "type": "allow"
      },
      "bundle_id": "capp_011CZkZjLP1cWxj5EtMmdgbq",
      "created_at": "2026-12-01T17:00:00Z",
      "match": {
        "condition": null,
        "hosts": [
          "example.com"
        ],
        "methods": [
          "GET",
          "HEAD",
          "OPTIONS"
        ],
        "path_patterns": [
          "^/docs(/|$)"
        ],
        "ports": [
          443
        ]
      },
      "read_only": false,
      "type": "bundle_domain",
      "updated_at": "2026-12-01T17:00:00Z"
    }
  ],
  "next_page": "next_page"
}
```
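
To read every Bundle Domain, a client can follow `next_page` until it is null. A minimal sketch, assuming `ANTHROPIC_API_KEY` is set and the cursor contains no JSON escape sequences; the function name `list_all_domains` is hypothetical, and `sed` stands in for a real JSON parser such as `jq`.

```bash
# Hypothetical helper: print the JSON body of every page, in the order returned.
# Usage: list_all_domains BUNDLE_ID
# Assumes ANTHROPIC_API_KEY is set in the environment.
list_all_domains() {
  local bundle_id="$1" cursor='' body
  while :; do
    # Request the largest allowed page; add the cursor after the first request.
    set -- --data-urlencode 'limit=100'
    if [ -n "$cursor" ]; then
      set -- "$@" --data-urlencode "page=$cursor"
    fi

    # --fail makes curl exit nonzero on an HTTP error, which ends the loop.
    body=$(curl --silent --show-error --fail --get "$@" \
      "https://api.anthropic.com/v1/organizations/claude_tag/bundles/$bundle_id/domains" \
      -H 'anthropic-version: 2026-10-21' \
      -H 'anthropic-beta: experimental-claude-tag-2026-10-21' \
      -H "Authorization: Bearer $ANTHROPIC_API_KEY") || return 1
    printf '%s\n' "$body"

    # A quoted next_page yields the cursor; null yields an empty string.
    # Assumption: the cursor contains no JSON escape sequences.
    cursor=$(printf '%s\n' "$body" | sed -n 's/.*"next_page": *"\([^"]*\)".*/\1/p')
    [ -n "$cursor" ] || return 0
  done
}
```

Call it as `list_all_domains "$BUNDLE_ID"`. The loop stops on a null cursor rather than on a short page, because a null `next_page` is the documented signal for the last page.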