---
title: List Bundle Targets
url: https://platform.claude.com/docs/en/api/beta/organization/claude_tag/bundles/targets/list
---

# List Bundle Targets

**GET** `/v1/organizations/claude_tag/bundles/{bundle_id}/targets`

List the Slack channels and Slack workspaces a Bundle is attached to, newest first by `created_at`. The list includes only channels and workspaces the organization owns. An attachment to anything else has no Bundle Target, so it does not appear.

## Path parameters

- `bundle_id: string`

  The Bundle's identifier, starting with `capp_`.

## Query parameters

- `limit: optional number`

  Number of items to return per page, between 1 and 100. Defaults to 20.

  format: int32, maximum: 100

- `page: optional string`

  Opaque cursor from a previous response's `next_page`.
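
A minimal sketch of how the path and query parameters could combine into one request. The helper name `list_targets_page` is hypothetical, and the client-side checks are an assumption that mirrors the documented rules (`capp_` prefix, `limit` from 1 to 100, default 20). The URL and headers are the ones in this page's example request.

```bash
# Hypothetical helper: fetch one page of Bundle Targets.
# Usage: list_targets_page BUNDLE_ID [LIMIT] [PAGE]
list_targets_page() {
  local bundle_id="$1"
  local limit="${2:-20}" # documented default
  local page="${3:-}"

  # Assumption: reject bad input locally instead of sending it.
  case "$bundle_id" in
    capp_*) ;;
    *) echo "bundle_id must start with capp_" >&2; return 2 ;;
  esac

  # These patterns match the integers 1 through 100.
  case "$limit" in
    [1-9] | [1-9][0-9] | 100) ;;
    *) echo "limit must be between 1 and 100" >&2; return 2 ;;
  esac

  # Collect the query arguments; send `page` only when there is a cursor.
  set -- --data-urlencode "limit=$limit"
  if [ -n "$page" ]; then
    set -- "$@" --data-urlencode "page=$page"
  fi

  # -G appends the encoded data to the URL as a query string on a GET.
  curl -sS -G "https://api.anthropic.com/v1/organizations/claude_tag/bundles/$bundle_id/targets" \
      "$@" \
      -H 'anthropic-version: 2026-10-21' \
      -H 'anthropic-beta: experimental-claude-tag-2026-10-21' \
      -H "Authorization: Bearer $ANTHROPIC_API_KEY"
}
```

For example, `list_targets_page "$BUNDLE_ID" 50` requests the first 50 items. The cursor is opaque, so the sketch URL-encodes it rather than assuming it is safe to place in a URL as is.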

## Headers

- `"anthropic-version": optional string`

  The version of the Claude API you want to use.

  Read more about [versioning and our version history](https://platform.claude.com/docs/en/api/versioning?sdk=http).

- `"anthropic-beta": optional array of AnthropicBeta`

  This endpoint is in beta. Although the header is typed as optional, requests to this endpoint must include `experimental-claude-tag-2026-10-21` in it.

  - `string`

  - `"computer-use-2024-10-22"`

  - `"computer-use-2025-01-24"`

  - `"output-128k-2025-02-19"`

  - `"mcp-client-2025-04-04"`

  - `"mcp-client-2025-11-20"`

  - `"dev-full-thinking-2025-05-14"`

  - `"interleaved-thinking-2025-05-14"`

  - `"code-execution-2025-05-22"`

  - `"context-1m-2025-08-07"`

  - `"context-management-2025-06-27"`

  - `"model-context-window-exceeded-2025-08-26"`

  - `"fast-mode-2026-02-01"`

  - `"output-300k-2026-03-24"`

  - `"user-profiles-2026-03-24"`

  - `"user-profiles-2026-08-18"`

  - `"user-profiles-2026-09-04"`

  - `"advisor-tool-2026-03-01"`

  - `"managed-agents-2026-04-01"`

  - `"dreaming-2026-04-21"`

  - `"thinking-token-count-2026-05-13"`

  - `"server-side-fallback-2026-06-01"`

  - `"server-side-fallback-2026-07-01"`

  - `"fallback-credit-2026-06-01"`

  - `"fallback-credit-2026-07-01"`

  - `"agent-memory-2026-07-22"`

  - `"mid-conversation-tool-changes-2026-07-01"`

  - `"compact-2026-01-12"`

  - `"computer-use-2025-11-24"`

  - `"mcp-tunnels-2026-06-22"`

  - `"structured-outputs-2025-11-13"`

  - `"task-budgets-2026-03-13"`

  - `"thinking-display-updates-2026-08-18"`

  - `"mid-conversation-output-config-2026-07-01"`

  - `"thinking-binding-controls-2026-08-01"`

  - `"mid-conversation-system-clear-at-2026-08-21"`

  - `"compact-2026-09-04"`

  - `"inline-tools-2026-09-15"`

  - `"mcp-client-2026-09-15"`

  - `"ce-plugins-2026-09-01"`

  - `"spend-limit-reads-2026-09-26"`

  - `"telemetry-destinations-2026-08-11"`

  - `"webhooks-2026-10-07"`

  - `"admin-user-sign-out-2026-10-08"`

  - `"message-threads-2026-08-12"`

  - `"analytics-usage-cost-2026-08-24"`

  - `"experimental-claude-tag-2026-10-21"`

  - `"admin-ip-allowlist-2026-10-22"`

  - `"ce-claude-code-managed-settings-2026-10-06"`

  - `"ce-connectors-2026-09-16"`

  - `"ce-project-tags-2026-10-09"`

  - `"efs-2026-10-01"`

  - `"google-managed-data-controls-2026-09-01"`

  - `"mcp-client-2026-11-21"`

  - `"platform-efs-attestation-2026-11-05"`

  - `"resumption-2026-10-08"`

  - `"thinking-display-titles-2026-12-01"`

  - `"user-profiles-billing-2026-10-01"`
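
Because the header takes an array, a request may carry other betas next to the required one. A minimal sketch, assuming the values are joined with commas in a single header; the helper name `beta_header` is hypothetical.

```bash
# Hypothetical helper: print an anthropic-beta header line that always
# includes the beta this endpoint requires.
# Usage: beta_header [EXTRA_BETA...]
beta_header() {
  local required="experimental-claude-tag-2026-10-21"
  local value="$required"
  local beta
  for beta in "$@"; do
    # Skip the required beta if the caller passes it again.
    if [ "$beta" != "$required" ]; then
      # Assumption: array values are comma-separated in one header.
      value="$value,$beta"
    fi
  done
  printf 'anthropic-beta: %s\n' "$value"
}
```

The output can be passed to `curl` as `-H "$(beta_header)"`.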

## Returns

- `data: array of BetaClaudeTagBundleTarget`

  Bundle Targets on this page, newest first.

  - `BetaClaudeTagSlackChannelBundleTarget object`

    One Bundle attached to one Slack channel. The Bundle can be used in that channel only.

    - `type: "slack_channel"`

    - `id: string`

      The Bundle Target's opaque identifier, starting with `btgt_`. It is unique to each Bundle Target and stable: the same Bundle and target always produce the same identifier, even after the Bundle is detached and attached again.

    - `created_at: string`

      Time the Bundle was attached.

      format: date-time

    - `slack_channel_id: string`

      The identifier of the Slack channel the Bundle is attached to, starting with `slch_`. It is the channel object's `id`, not Slack's `channel_id`.

  - `BetaClaudeTagSlackWorkspaceBundleTarget object`

    One Bundle attached to one Slack workspace. The Bundle can be used in the workspace and in every channel in it.

    - `type: "slack_workspace"`

    - `id: string`

      The Bundle Target's opaque identifier, starting with `btgt_`. It is unique to each Bundle Target and stable: the same Bundle and target always produce the same identifier, even after the Bundle is detached and attached again.

    - `created_at: string`

      Time the Bundle was attached.

      format: date-time

    - `slack_workspace_id: string`

      The identifier of the Slack workspace the Bundle is attached to, starting with `slws_`.

- `next_page: string or null`

  Cursor for the next page; pass it as the `page` query parameter. It is `null` on the last page.
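
A minimal sketch of cursor pagination: request a page, send its `next_page` back as `page`, and stop when the cursor is `null`. The helper name `list_all_targets` is hypothetical. Reading the cursor with `sed` is a simplification that assumes the cursor contains no escaped characters.

```bash
# Hypothetical helper: print the response body of every page, in order.
# Usage: list_all_targets BUNDLE_ID
list_all_targets() {
  local bundle_id="$1"
  local page=""
  local body
  while :; do
    # Use the maximum page size; add `page` only after the first request.
    set -- --data-urlencode "limit=100"
    if [ -n "$page" ]; then
      set -- "$@" --data-urlencode "page=$page"
    fi

    # --fail makes curl exit non-zero on HTTP 4xx/5xx, which ends the loop.
    body=$(curl -sS --fail -G \
        "https://api.anthropic.com/v1/organizations/claude_tag/bundles/$bundle_id/targets" \
        "$@" \
        -H 'anthropic-version: 2026-10-21' \
        -H 'anthropic-beta: experimental-claude-tag-2026-10-21' \
        -H "Authorization: Bearer $ANTHROPIC_API_KEY") || return 1
    printf '%s\n' "$body"

    # Assumption: the cursor has no escaped characters. An unquoted null
    # does not match the pattern, so `page` ends up empty on the last page.
    page=$(printf '%s\n' "$body" |
        sed -n 's/.*"next_page"[[:space:]]*:[[:space:]]*"\([^"]*\)".*/\1/p')
    if [ -z "$page" ]; then
      break
    fi
  done
}
```

A JSON parser is a safer way to read the cursor in production code; `sed` only keeps the sketch free of extra dependencies.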

## Errors

In addition to the codes below, any method can return the general [HTTP errors](https://platform.claude.com/docs/en/api/errors?sdk=http).

Each code below is the value of `error.details.error_code` in the response body.

- `api_key_scope_missing` (HTTP status 403)

  The API key lacks the scope the request needs: `read:claude_tag` for a read, `write:claude_tag` for a change.

- `claude_tag_writes_not_enabled` (HTTP status 403)

  Changes through the Claude Tag API are not enabled for the organization.

- `compliance_configuration_restricted` (HTTP status 403)

  The organization's compliance configuration does not let Claude Tag store anything new.

- `organization_level_scoped_api_key_required` (HTTP status 403)

  The credential is not a scoped API key bound at the organization level.
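
All four codes share HTTP status 403, so a client has to read `error.details.error_code` to tell them apart. A minimal sketch, assuming `error_code` appears once in the body; the helper name `explain_error` and the message wording are hypothetical.

```bash
# Hypothetical helper: read an error body on stdin and print a short hint.
explain_error() {
  local code
  # Assumption: `error_code` appears once, at error.details.error_code.
  code=$(sed -n 's/.*"error_code"[[:space:]]*:[[:space:]]*"\([^"]*\)".*/\1/p')

  # The messages are illustrative summaries, not API output.
  case "$code" in
    api_key_scope_missing)
      echo "missing scope: read:claude_tag to read, write:claude_tag to change" ;;
    claude_tag_writes_not_enabled)
      echo "changes are not enabled for the organization" ;;
    compliance_configuration_restricted)
      echo "compliance configuration blocks storing anything new" ;;
    organization_level_scoped_api_key_required)
      echo "use a scoped API key bound at the organization level" ;;
    *)
      # No code or an unlisted code: fall back to the general HTTP errors.
      echo "see the general HTTP errors" ;;
  esac
}
```

Pipe a failed response body into the helper, for example `printf '%s' "$body" | explain_error`. The default branch keeps the client working when it receives a code it does not recognize.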

## Example

```bash
# Set BUNDLE_ID (starts with capp_) and ANTHROPIC_API_KEY before running.
curl "https://api.anthropic.com/v1/organizations/claude_tag/bundles/$BUNDLE_ID/targets" \
    -H 'anthropic-version: 2026-10-21' \
    -H 'anthropic-beta: experimental-claude-tag-2026-10-21' \
    -H "Authorization: Bearer $ANTHROPIC_API_KEY"
```

### Response (200)

```json
{
  "data": [
    {
      "id": "id",
      "created_at": "2019-12-27T18:11:19.117Z",
      "slack_channel_id": "slack_channel_id",
      "type": "slack_channel"
    }
  ],
  "next_page": "next_page"
}
```
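
Each item in `data` carries either `slack_channel_id` or `slack_workspace_id`, depending on its `type`. A minimal sketch that prints one line per target; the helper name `summarize_targets` is hypothetical, and the text matching assumes identifiers contain no escaped characters.

```bash
# Hypothetical helper: read a response body on stdin and print
# "channel ID" or "workspace ID" for each Bundle Target, in response order.
summarize_targets() {
  # grep -o emits each matching key/value pair on its own line, and sed
  # reduces the pair to its kind and value.
  # Assumption: identifiers contain no escaped characters.
  grep -oE '"slack_(channel|workspace)_id"[[:space:]]*:[[:space:]]*"[^"]*"' |
      sed -E 's/^"slack_(channel|workspace)_id"[[:space:]]*:[[:space:]]*"([^"]*)"$/\1 \2/'
}
```

Piping the sample response into `summarize_targets` prints `channel slack_channel_id`, since that sample uses a placeholder value for the identifier.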