---
title: List Bundles
url: https://platform.claude.com/docs/en/api/beta/organization/claude_tag/bundles/list
---

# List Bundles

**GET** `/v1/organizations/claude_tag/bundles`

List the organization's Bundles, newest first by `created_at`. Bundles that Claude Tag manages for itself are not listed.

## Query parameters

- `limit: optional number`

  Number of items to return per page, between 1 and 100. Defaults to 20.

  format: int32, minimum: 1, maximum: 100

- `page: optional string`

  Opaque cursor from a previous response's `next_page`. Omit it to fetch the first page.
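
A minimal sketch of passing both parameters with curl. The helper name `list_bundles_page` and the client-side range check are assumptions for illustration; the URL and headers match this page's example request, and `ANTHROPIC_API_KEY` is assumed to be set.

```bash
# Hypothetical helper: fetch one page of Bundles.
# Usage: list_bundles_page [limit] [page]
# Assumes ANTHROPIC_API_KEY is set in the environment.
list_bundles_page() {
  local limit="${1:-20}"
  local page="${2:-}"

  # Accept only integers in the documented range of 1 to 100.
  case "$limit" in
    [1-9] | [1-9][0-9] | 100) ;;
    *)
      echo "limit must be an integer between 1 and 100" >&2
      return 2
      ;;
  esac

  # Collect the query parameters; send `page` only when a cursor was given.
  set -- --data-urlencode "limit=$limit"
  if [ -n "$page" ]; then
    set -- "$@" --data-urlencode "page=$page"
  fi

  # -G appends the URL-encoded pairs to the URL as a GET query string.
  curl -sS -G https://api.anthropic.com/v1/organizations/claude_tag/bundles "$@" \
    -H 'anthropic-version: 2026-10-21' \
    -H 'anthropic-beta: experimental-claude-tag-2026-10-21' \
    -H "Authorization: Bearer $ANTHROPIC_API_KEY"
}
```

For example, `list_bundles_page 50` requests the first 50 Bundles. Because the cursor is opaque, the sketch URL-encodes it and passes it back unchanged rather than parsing it.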

## Headers

- `"anthropic-version": optional string`

  The version of the Claude API you want to use.

  Read more about [versioning and our version history](https://platform.claude.com/docs/en/api/versioning?sdk=http).

- `"anthropic-beta": optional array of AnthropicBeta`

  This endpoint is in beta: although the header is marked optional, requests to this endpoint must send `experimental-claude-tag-2026-10-21` in it.

  - `string`

  - `"computer-use-2024-10-22"`

  - `"computer-use-2025-01-24"`

  - `"output-128k-2025-02-19"`

  - `"mcp-client-2025-04-04"`

  - `"mcp-client-2025-11-20"`

  - `"dev-full-thinking-2025-05-14"`

  - `"interleaved-thinking-2025-05-14"`

  - `"code-execution-2025-05-22"`

  - `"context-1m-2025-08-07"`

  - `"context-management-2025-06-27"`

  - `"model-context-window-exceeded-2025-08-26"`

  - `"fast-mode-2026-02-01"`

  - `"output-300k-2026-03-24"`

  - `"user-profiles-2026-03-24"`

  - `"user-profiles-2026-08-18"`

  - `"user-profiles-2026-09-04"`

  - `"advisor-tool-2026-03-01"`

  - `"managed-agents-2026-04-01"`

  - `"dreaming-2026-04-21"`

  - `"thinking-token-count-2026-05-13"`

  - `"server-side-fallback-2026-06-01"`

  - `"server-side-fallback-2026-07-01"`

  - `"fallback-credit-2026-06-01"`

  - `"fallback-credit-2026-07-01"`

  - `"agent-memory-2026-07-22"`

  - `"mid-conversation-tool-changes-2026-07-01"`

  - `"compact-2026-01-12"`

  - `"computer-use-2025-11-24"`

  - `"mcp-tunnels-2026-06-22"`

  - `"structured-outputs-2025-11-13"`

  - `"task-budgets-2026-03-13"`

  - `"thinking-display-updates-2026-08-18"`

  - `"mid-conversation-output-config-2026-07-01"`

  - `"thinking-binding-controls-2026-08-01"`

  - `"mid-conversation-system-clear-at-2026-08-21"`

  - `"compact-2026-09-04"`

  - `"inline-tools-2026-09-15"`

  - `"mcp-client-2026-09-15"`

  - `"ce-plugins-2026-09-01"`

  - `"spend-limit-reads-2026-09-26"`

  - `"telemetry-destinations-2026-08-11"`

  - `"webhooks-2026-10-07"`

  - `"admin-user-sign-out-2026-10-08"`

  - `"message-threads-2026-08-12"`

  - `"analytics-usage-cost-2026-08-24"`

  - `"experimental-claude-tag-2026-10-21"`

  - `"admin-ip-allowlist-2026-10-22"`

  - `"ce-claude-code-managed-settings-2026-10-06"`

  - `"ce-connectors-2026-09-16"`

  - `"ce-project-tags-2026-10-09"`

  - `"efs-2026-10-01"`

  - `"google-managed-data-controls-2026-09-01"`

  - `"mcp-client-2026-11-21"`

  - `"platform-efs-attestation-2026-11-05"`

  - `"resumption-2026-10-08"`

  - `"thinking-display-titles-2026-12-01"`

  - `"user-profiles-billing-2026-10-01"`

## Returns

- `data: array of BetaClaudeTagBundle`

  Bundles on this page, newest first.

  - `type: "bundle"`

  - `id: string`

    The Bundle's identifier. Starts with `capp_`.

  - `created_at: string`

    Time the Bundle was created.

    format: date-time

  - `description: string or null`

    What the Bundle is for. Null when the Bundle has no description.

  - `display_name: string`

    The Bundle's name. Always set.

  - `instructions: string or null`

    Instructions for Claude, added to the instructions of every session that can use the Bundle. Null when the Bundle has no instructions.

  - `updated_at: string`

    Time of the last change to the Bundle.

    format: date-time

- `next_page: string or null`

  Cursor for the next page. Null on the last page.
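
A minimal sketch of walking every page by feeding `next_page` back in as `page` until it is null. The helper name `list_all_bundles` and the tab-separated output are assumptions for illustration; it also assumes `jq` is installed and `ANTHROPIC_API_KEY` is set.

```bash
# Hypothetical helper: print id, display_name, and description for every Bundle.
# Assumes jq is installed and ANTHROPIC_API_KEY is set.
list_all_bundles() {
  local page=''
  local body
  while :; do
    # Request the largest documented page size; add the cursor after page one.
    set -- --data-urlencode 'limit=100'
    if [ -n "$page" ]; then
      set -- "$@" --data-urlencode "page=$page"
    fi

    # -f makes curl exit non-zero on an HTTP error, which stops the loop.
    body=$(curl -fsS -G https://api.anthropic.com/v1/organizations/claude_tag/bundles "$@" \
      -H 'anthropic-version: 2026-10-21' \
      -H 'anthropic-beta: experimental-claude-tag-2026-10-21' \
      -H "Authorization: Bearer $ANTHROPIC_API_KEY") || return 1

    # description can be null, so substitute an empty string.
    printf '%s' "$body" |
      jq -r '.data[] | [.id, .display_name, (.description // "")] | @tsv'

    # A null next_page yields an empty string, which marks the last page.
    page=$(printf '%s' "$body" | jq -r '.next_page // empty')
    [ -n "$page" ] || break
  done
}
```

The loop stops on a null `next_page` rather than on a short `data` array, since the null cursor is the documented end-of-list signal.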

## Errors

Each code below is the value of `error.details.error_code` in the response body. In addition to these, any method can return the general [HTTP errors](https://platform.claude.com/docs/en/api/errors?sdk=http).

- `api_key_scope_missing` (HTTP status 403)

  The API key lacks the scope the request needs: `read:claude_tag` for a read (such as this request), `write:claude_tag` for a change.

- `claude_tag_writes_not_enabled` (HTTP status 403)

  Changes through the Claude Tag API are not enabled for the organization.

- `compliance_configuration_restricted` (HTTP status 403)

  The organization's compliance configuration does not let Claude Tag store anything new.

- `organization_level_scoped_api_key_required` (HTTP status 403)

  The credential is not a scoped API key that is bound at the organization level.
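
All four codes share HTTP status 403, so the status alone does not tell them apart. A minimal sketch of branching on `error.details.error_code` instead; the helper names and the message wording are assumptions for illustration, and `jq` is assumed to be installed.

```bash
# Hypothetical helper: map a documented error code to a short message.
describe_error_code() {
  case "$1" in
    api_key_scope_missing)
      echo "The API key lacks the required scope (read:claude_tag for a read)." ;;
    claude_tag_writes_not_enabled)
      echo "Changes through the Claude Tag API are not enabled." ;;
    compliance_configuration_restricted)
      echo "The compliance configuration blocks storing anything new." ;;
    organization_level_scoped_api_key_required)
      echo "Use a scoped API key bound at the organization level." ;;
    *)
      echo "No Claude Tag error code; see the general HTTP errors." ;;
  esac
}

# Hypothetical helper: read an error body on stdin and describe it.
# Assumes jq is installed; a missing code becomes an empty string.
explain_error() {
  describe_error_code "$(jq -r '.error.details.error_code // empty')"
}
```

Pipe the body of a failed response into `explain_error`. With curl, omit `-f` for that request, because `-f` discards the response body on an HTTP error.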

## Example

```bash
# List the first page of Bundles using the default limit of 20.
curl https://api.anthropic.com/v1/organizations/claude_tag/bundles \
    -H 'anthropic-version: 2026-10-21' \
    -H 'anthropic-beta: experimental-claude-tag-2026-10-21' \
    -H "Authorization: Bearer $ANTHROPIC_API_KEY"
```

### Response (200)

```json
{
  "data": [
    {
      "id": "id",
      "created_at": "2019-12-27T18:11:19.117Z",
      "description": "description",
      "display_name": "display_name",
      "instructions": "instructions",
      "type": "bundle",
      "updated_at": "2019-12-27T18:11:19.117Z"
    }
  ],
  "next_page": "next_page"
}
```