---
title: List Connector RBAC Roles
url: https://platform.claude.com/docs/en/api/beta/organization/connectors/rbac_roles/list
---

# List Connector RBAC Roles

**GET** `/v1/organizations/connectors/{connector_id}/rbac_roles`

List what each of the organization's RBAC Roles grants for one Connector.

The response has one entry per RBAC Role in the organization, whether or not the role
grants the connector, in the order the List RBAC Roles endpoint returns the roles. An
organization with no RBAC Roles gets an empty list. Entries do not include a role's
`display_name`; read it with the Get RBAC Role endpoint, which needs its own scopes.

RBAC Roles limit only members whose organization role is `managed`. Such a member may
use the connector when any RBAC Role they hold grants it; the Connector's `enabled`
switch and `tool_policies` still apply.
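
The "any role grants it" rule can be sketched as a small function that combines the
`permission` values of the roles one member holds. This is a minimal sketch: the name
`rbac_outcome` and its output words are hypothetical, and it assumes that `allow`, `ask`,
and `custom` each count as a grant. It models only the RBAC step, not `enabled` or
`tool_policies`.

```bash
# Hypothetical helper, not part of the API.
# Usage: rbac_outcome ORG_ROLE [PERMISSION...]
rbac_outcome() {
  local org_role="$1" permission saw_unknown=false
  shift

  # RBAC Roles limit only members whose organization role is `managed`.
  if [ "$org_role" != managed ]; then
    echo not_limited
    return 0
  fi

  for permission in "$@"; do
    case "$permission" in
      # Assumption: each of these values counts as granting the connector.
      allow | ask | custom) echo granted; return 0 ;;
      # `unknown` is not `blocked`; remember it and keep looking for a grant.
      unknown) saw_unknown=true ;;
    esac
  done

  if [ "$saw_unknown" = true ]; then echo undetermined; else echo not_granted; fi
}

rbac_outcome managed blocked ask      # granted
rbac_outcome managed blocked unknown  # undetermined
```

One granting role is enough, so an `unknown` entry affects the result only when no other
role the member holds grants the connector.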

An entry's `permission` is `unknown` when this endpoint could not determine that role's
access, either because the role holds more permissions than this endpoint reads or
because the role was no longer found when its permissions were read. Do not treat
`unknown` as `blocked`. Request the page again; if the value persists, list that role's
permissions with the List RBAC Role Permissions endpoint, which needs one of its own
scopes, such as `read:org_audit`.
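
A minimal sketch of that retry, assuming `curl` and `jq` are installed and
`ANTHROPIC_API_KEY` holds an accepted credential. The function names are hypothetical,
the single retry is an arbitrary choice, and only the first page is read.

```bash
# Hypothetical helper: fetch the first page of entries for one Connector ID.
fetch_first_page() {
  curl -sS --fail \
    "https://api.anthropic.com/v1/organizations/connectors/$1/rbac_roles" \
    -H 'anthropic-version: 2026-10-21' \
    -H 'anthropic-beta: ce-connectors-2026-09-16' \
    -H "Authorization: Bearer $ANTHROPIC_API_KEY"
}

# Hypothetical helper: print the role IDs that are still `unknown` after a second read.
still_unknown_roles() {
  local connector_id="$1" body unknown_ids attempt
  for attempt in 1 2; do  # Assumption: one retry is enough for illustration.
    body=$(fetch_first_page "$connector_id") || return 1
    unknown_ids=$(printf '%s' "$body" |
      jq -r '.data[] | select(.permission == "unknown") | .rbac_role_id') || return 1
    # Every role on the page was resolved, so there is nothing to report.
    if [ -z "$unknown_ids" ]; then return 0; fi
  done
  printf '%s\n' "$unknown_ids"
}
```

The IDs printed by `still_unknown_roles "$CONNECTOR_ID"` are the roles to look up with
the List RBAC Role Permissions endpoint.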

**Accepted credentials:** an Admin API key with the `read:connectors` or `read:org_audit` scope, or a Compliance Access Key with the `read:compliance_org_data` scope. The `read:compliance_org_data` scope is accepted only while the Compliance API is enabled.

Every request must include the beta header `anthropic-beta: ce-connectors-2026-09-16`. A request without it returns `404`, exactly as if the endpoint did not exist. The Connectors API is in beta and is available to Claude Enterprise organizations only. It is not available to Claude Platform (Claude Console) organizations, or to organizations with HIPAA readiness enabled.
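
Because a missing beta header looks the same as a nonexistent endpoint, it can help to check the status code before parsing a body. A minimal sketch, assuming `curl` is installed and `ANTHROPIC_API_KEY` holds an accepted credential; the name `connectors_preflight` and its messages are hypothetical.

```bash
# Hypothetical helper: request one entry and report only the HTTP status.
connectors_preflight() {
  local http_code
  http_code=$(curl -sS -o /dev/null -w '%{http_code}' \
    "https://api.anthropic.com/v1/organizations/connectors/$1/rbac_roles?limit=1" \
    -H 'anthropic-version: 2026-10-21' \
    -H 'anthropic-beta: ce-connectors-2026-09-16' \
    -H "Authorization: Bearer $ANTHROPIC_API_KEY") || return 1

  case "$http_code" in
    200) echo ok ;;
    *) echo "unexpected status $http_code"; return 1 ;;
  esac
}
```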

## Path parameters

- `connector_id: string`

  ID of the Connector (prefixed `mcpsrv_`).

## Query parameters

- `limit: optional number`

  Page size; default 20, max 100.

  default: 20, minimum: 1, maximum: 100

- `organization_id: optional string`

  The organization to read, given as its UUID or its `org_`-prefixed ID. A value in neither form returns a 400.

  A `read:compliance_org_data` or `read:org_audit` key created for all of a parent organization's linked organizations may pass a child organization of that parent, which is read instead of the organization the key was created in. An organization that is not a child of the key's parent, or where the Connectors API is not available, returns a 404.

  Any other key may pass only its own organization's ID; another organization returns a 404. A key with no organization of its own must always pass `organization_id`.

- `page: optional string`

  Opaque cursor from a previous response's `next_page`.
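
The query parameters can be combined in one request as sketched here, assuming `curl` is installed and `ANTHROPIC_API_KEY` holds an accepted credential. The name `list_roles_page` and its argument order are hypothetical, and the `limit` check is a client-side convenience that mirrors the documented range.

```bash
# Hypothetical helper.
# Usage: list_roles_page CONNECTOR_ID [LIMIT] [ORGANIZATION_ID] [PAGE]
list_roles_page() {
  local connector_id="$1" limit="${2:-20}" organization_id="${3:-}" page="${4:-}"

  # Reject values outside the documented 1..100 range before sending anything.
  case "$limit" in
    *[!0-9]*) echo "limit must be an integer" >&2; return 2 ;;
  esac
  if [ "$limit" -lt 1 ] || [ "$limit" -gt 100 ]; then
    echo "limit must be between 1 and 100" >&2
    return 2
  fi

  # Collect curl arguments, adding optional parameters only when they are set.
  set -- --data-urlencode "limit=$limit"
  if [ -n "$organization_id" ]; then
    set -- "$@" --data-urlencode "organization_id=$organization_id"
  fi
  if [ -n "$page" ]; then
    set -- "$@" --data-urlencode "page=$page"
  fi

  # -G sends the encoded values as a query string on a GET request.
  curl -sS --fail -G \
    "https://api.anthropic.com/v1/organizations/connectors/$connector_id/rbac_roles" \
    -H 'anthropic-version: 2026-10-21' \
    -H 'anthropic-beta: ce-connectors-2026-09-16' \
    -H "Authorization: Bearer $ANTHROPIC_API_KEY" \
    "$@"
}
```

Since `page` is opaque, `--data-urlencode` avoids any assumption about which characters the cursor contains.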

## Headers

- `"anthropic-beta": array of AnthropicBeta`

  This endpoint is in beta: requests must send `ce-connectors-2026-09-16` in this header.

  - `string`

  - `"computer-use-2024-10-22"`

  - `"computer-use-2025-01-24"`

  - `"output-128k-2025-02-19"`

  - `"mcp-client-2025-04-04"`

  - `"mcp-client-2025-11-20"`

  - `"dev-full-thinking-2025-05-14"`

  - `"interleaved-thinking-2025-05-14"`

  - `"code-execution-2025-05-22"`

  - `"context-1m-2025-08-07"`

  - `"context-management-2025-06-27"`

  - `"model-context-window-exceeded-2025-08-26"`

  - `"fast-mode-2026-02-01"`

  - `"output-300k-2026-03-24"`

  - `"user-profiles-2026-03-24"`

  - `"user-profiles-2026-08-18"`

  - `"user-profiles-2026-09-04"`

  - `"advisor-tool-2026-03-01"`

  - `"managed-agents-2026-04-01"`

  - `"dreaming-2026-04-21"`

  - `"thinking-token-count-2026-05-13"`

  - `"server-side-fallback-2026-06-01"`

  - `"server-side-fallback-2026-07-01"`

  - `"fallback-credit-2026-06-01"`

  - `"fallback-credit-2026-07-01"`

  - `"agent-memory-2026-07-22"`

  - `"mid-conversation-tool-changes-2026-07-01"`

  - `"compact-2026-01-12"`

  - `"computer-use-2025-11-24"`

  - `"mcp-tunnels-2026-06-22"`

  - `"structured-outputs-2025-11-13"`

  - `"task-budgets-2026-03-13"`

  - `"thinking-display-updates-2026-08-18"`

  - `"mid-conversation-output-config-2026-07-01"`

  - `"thinking-binding-controls-2026-08-01"`

  - `"mid-conversation-system-clear-at-2026-08-21"`

  - `"compact-2026-09-04"`

  - `"inline-tools-2026-09-15"`

  - `"mcp-client-2026-09-15"`

  - `"ce-plugins-2026-09-01"`

  - `"spend-limit-reads-2026-09-26"`

  - `"telemetry-destinations-2026-08-11"`

  - `"webhooks-2026-10-07"`

  - `"admin-user-sign-out-2026-10-08"`

  - `"message-threads-2026-08-12"`

  - `"analytics-usage-cost-2026-08-24"`

  - `"experimental-claude-tag-2026-10-21"`

  - `"admin-ip-allowlist-2026-10-22"`

  - `"ce-claude-code-managed-settings-2026-10-06"`

  - `"ce-connectors-2026-09-16"`

  - `"ce-project-tags-2026-10-09"`

  - `"efs-2026-10-01"`

  - `"google-managed-data-controls-2026-09-01"`

  - `"mcp-client-2026-11-21"`

  - `"platform-efs-attestation-2026-11-05"`

  - `"resumption-2026-10-08"`

  - `"thinking-display-titles-2026-12-01"`

  - `"user-profiles-billing-2026-10-01"`

## Returns

- `data: array of BetaConnectorRBACRole`

  - `type: "connector_rbac_role"`

    Object type. Always `connector_rbac_role`.

    default: connector_rbac_role

  - `connector_id: string`

    Tagged ID of the connector (`mcpsrv_` prefix).

  - `granted_via: "all_connectors" or "connector" or null`

    `null` when `permission` is `blocked` or `unknown`. Otherwise `connector` when the role has a tool-access grant on this connector or one of its tools, and `all_connectors` when only the role's grant on all connectors grants it. This field says where a grant exists, not which grant set the `permission` level.

    - `"all_connectors"`

    - `"connector"`

  - `permission: "allow" or "ask" or "blocked" or 2 more`

    One of `allow` (members need not approve each tool call), `ask` (members approve tool calls), `blocked` (the role does not grant the connector), `custom` (the role grants some of the connector's tools individually), or `unknown`. The value is `unknown` when this endpoint did not read the role's grants, because the role holds more permissions than this endpoint reads or was no longer found when its grants were read; list the grants with the List RBAC Role Permissions endpoint.

    - `"allow"`

    - `"ask"`

    - `"blocked"`

    - `"custom"`

    - `"unknown"`

  - `rbac_role_id: string`

    Tagged ID of the RBAC Role (`rbac_role_` prefix), as the RBAC Roles endpoints list it.

- `next_page: string or null`

  Token to pass as `page` in the next request to retrieve the next page of data.
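
To read every entry, pass each `next_page` back as `page`. A minimal sketch, assuming `curl` and `jq` are installed, `ANTHROPIC_API_KEY` holds an accepted credential, and a `null` `next_page` marks the last page; the name `list_all_roles` is hypothetical.

```bash
# Hypothetical helper: print every entry for one Connector ID, one JSON object per line.
list_all_roles() {
  local connector_id="$1" page='' body
  while :; do
    # Use the largest documented page size; send the cursor after the first request.
    set -- --data-urlencode 'limit=100'
    if [ -n "$page" ]; then
      set -- "$@" --data-urlencode "page=$page"
    fi

    body=$(curl -sS --fail -G \
      "https://api.anthropic.com/v1/organizations/connectors/$connector_id/rbac_roles" \
      -H 'anthropic-version: 2026-10-21' \
      -H 'anthropic-beta: ce-connectors-2026-09-16' \
      -H "Authorization: Bearer $ANTHROPIC_API_KEY" \
      "$@") || return 1

    printf '%s' "$body" | jq -c '.data[]' || return 1

    # Assumption: a null `next_page` means there are no more pages.
    page=$(printf '%s' "$body" | jq -r '.next_page // empty') || return 1
    if [ -z "$page" ]; then return 0; fi
  done
}
```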

## Example

```bash
curl "https://api.anthropic.com/v1/organizations/connectors/$CONNECTOR_ID/rbac_roles" \
    -H 'anthropic-version: 2026-10-21' \
    -H 'anthropic-beta: ce-connectors-2026-09-16' \
    -H "Authorization: Bearer $ANTHROPIC_API_KEY"
```

### Response (200)

```json
{
  "data": [
    {
      "connector_id": "connector_id",
      "granted_via": "all_connectors",
      "permission": "allow",
      "rbac_role_id": "rbac_role_id",
      "type": "connector_rbac_role"
    }
  ],
  "next_page": "next_page"
}
```
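
A response in this shape can be reduced to one row per role. A minimal sketch, assuming `jq` is installed; the name `summarize_roles` and the `-` placeholder for a `null` `granted_via` are hypothetical choices.

```bash
# Hypothetical helper: read a response on stdin and print tab-separated columns:
# role ID, permission, and where the grant exists ("-" when granted_via is null).
summarize_roles() {
  jq -r '.data[] | [.rbac_role_id, .permission, (.granted_via // "-")] | @tsv'
}
```

Pipe the output of the `curl` request into `summarize_roles`. Rows that end in `all_connectors` are roles whose access comes only from a grant on all connectors.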