---
title: List Connector Request Blocks
url: https://platform.claude.com/docs/en/api/beta/organization/connector_request_blocks/list
---

# List Connector Request Blocks

**GET** `/v1/organizations/connector_request_blocks`

List the organization's Connector Request Blocks, the most recently set first.

A Connector Request Block stops the organization's members from requesting a specific
directory connector in claude.ai. It has no ID of its own and is identified by
`directory_connector.id`. A block does not expire, can exist for a connector that nobody
requested, and is independent of a Connector Request's `status`.

A block is set in any of these ways:

- The Set Connector Request Block endpoint is called.
- A Connector Request is denied with `block`.
- An owner declines the connector with a block in claude.ai.

A block is removed in any of these ways:

- The Delete Connector Request Block endpoint is called.
- The connector's Connector Request is approved.
- An owner enables the connector in claude.ai.

**Accepted credentials:** an Admin API key with the `read:connectors` or `read:org_audit` scope, or a Compliance Access Key with the `read:compliance_org_data` scope. The `read:compliance_org_data` scope is accepted only while the Compliance API is enabled.

Every request must include the beta header `anthropic-beta: ce-connectors-2026-09-16`. A request without it returns `404`, exactly as if the endpoint did not exist. The Connectors API is in beta and is available to Claude Enterprise organizations only. It is not available to Claude Platform (Claude Console) organizations, or to organizations with HIPAA readiness enabled.
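
Because a missing beta header looks the same as a missing endpoint, it can help to probe access once with the header set. The following is a minimal sketch: `check_connectors_access` is a hypothetical helper name, and `ANTHROPIC_API_KEY` is assumed to hold one of the accepted credentials.

```bash
# Hypothetical helper: requests one item and reports only the HTTP status.
# Assumption: ANTHROPIC_API_KEY holds an accepted credential.
check_connectors_access() {
  # -o /dev/null discards the body; -w prints the status code instead.
  http_code=$(curl -s -o /dev/null -w '%{http_code}' \
    'https://api.anthropic.com/v1/organizations/connector_request_blocks?limit=1' \
    -H 'anthropic-version: 2026-10-21' \
    -H 'anthropic-beta: ce-connectors-2026-09-16' \
    -H "Authorization: Bearer $ANTHROPIC_API_KEY")

  case "$http_code" in
    200)
      echo "ok"
      ;;
    *)
      echo "unexpected status: $http_code"
      return 1
      ;;
  esac
}
```

The function returns a non-zero status for anything other than `200`, so a script can stop early with `check_connectors_access || exit 1`.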

## Query parameters

- `limit: optional number`

  Page size; default 20, max 1000.

  default: 20, minimum: 1, maximum: 1000

- `organization_id: optional string`

  For a `read:compliance_org_data` or `read:org_audit` key created for all of a parent organization's linked organizations, this selects a child organization of that parent to read instead of the organization the key was created in. Give the organization's UUID or its `org_`-prefixed ID; a value that is neither returns `400`. An organization that is not a child of the key's parent, or where the Connectors API is not available, returns `404`.

  Any other key may pass only its own organization's ID here; another organization's ID returns `404`. A key with no organization of its own must always pass `organization_id`.

- `page: optional string`

  Opaque cursor from a previous response's `next_page`.
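
One way to combine these parameters is sketched below, assuming a key that is allowed to read the given organization. The helper name `list_blocks_page` and the page size of 100 are illustrative choices, not part of the API.

```bash
# Hypothetical helper: fetches one page of blocks for one organization.
#   $1: organization UUID or org_-prefixed ID
#   $2: optional cursor taken from a previous response's next_page
list_blocks_page() {
  org_id=$1
  page=${2:-}

  # -G sends the --data-urlencode values as a query string on a GET request.
  # Assumption: 100 is an arbitrary page size within the allowed 1 to 1000.
  set -- -G \
    --data-urlencode 'limit=100' \
    --data-urlencode "organization_id=$org_id"

  # Send page only when a cursor was supplied.
  if [ -n "$page" ]; then
    set -- "$@" --data-urlencode "page=$page"
  fi

  curl -sS "$@" \
    https://api.anthropic.com/v1/organizations/connector_request_blocks \
    -H 'anthropic-version: 2026-10-21' \
    -H 'anthropic-beta: ce-connectors-2026-09-16' \
    -H "Authorization: Bearer $ANTHROPIC_API_KEY"
}
```

Since the cursor is opaque, passing it through `--data-urlencode` avoids assuming anything about which characters it contains.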

## Headers

- `"anthropic-beta": array of AnthropicBeta`

  This endpoint is in beta: requests must send `ce-connectors-2026-09-16` in this header.

  - `string`

  - `"computer-use-2024-10-22"`

  - `"computer-use-2025-01-24"`

  - `"output-128k-2025-02-19"`

  - `"mcp-client-2025-04-04"`

  - `"mcp-client-2025-11-20"`

  - `"dev-full-thinking-2025-05-14"`

  - `"interleaved-thinking-2025-05-14"`

  - `"code-execution-2025-05-22"`

  - `"context-1m-2025-08-07"`

  - `"context-management-2025-06-27"`

  - `"model-context-window-exceeded-2025-08-26"`

  - `"fast-mode-2026-02-01"`

  - `"output-300k-2026-03-24"`

  - `"user-profiles-2026-03-24"`

  - `"user-profiles-2026-08-18"`

  - `"user-profiles-2026-09-04"`

  - `"advisor-tool-2026-03-01"`

  - `"managed-agents-2026-04-01"`

  - `"dreaming-2026-04-21"`

  - `"thinking-token-count-2026-05-13"`

  - `"server-side-fallback-2026-06-01"`

  - `"server-side-fallback-2026-07-01"`

  - `"fallback-credit-2026-06-01"`

  - `"fallback-credit-2026-07-01"`

  - `"agent-memory-2026-07-22"`

  - `"mid-conversation-tool-changes-2026-07-01"`

  - `"compact-2026-01-12"`

  - `"computer-use-2025-11-24"`

  - `"mcp-tunnels-2026-06-22"`

  - `"structured-outputs-2025-11-13"`

  - `"task-budgets-2026-03-13"`

  - `"thinking-display-updates-2026-08-18"`

  - `"mid-conversation-output-config-2026-07-01"`

  - `"thinking-binding-controls-2026-08-01"`

  - `"mid-conversation-system-clear-at-2026-08-21"`

  - `"compact-2026-09-04"`

  - `"inline-tools-2026-09-15"`

  - `"mcp-client-2026-09-15"`

  - `"ce-plugins-2026-09-01"`

  - `"spend-limit-reads-2026-09-26"`

  - `"telemetry-destinations-2026-08-11"`

  - `"webhooks-2026-10-07"`

  - `"admin-user-sign-out-2026-10-08"`

  - `"message-threads-2026-08-12"`

  - `"analytics-usage-cost-2026-08-24"`

  - `"experimental-claude-tag-2026-10-21"`

  - `"admin-ip-allowlist-2026-10-22"`

  - `"ce-claude-code-managed-settings-2026-10-06"`

  - `"ce-connectors-2026-09-16"`

  - `"ce-project-tags-2026-10-09"`

  - `"efs-2026-10-01"`

  - `"google-managed-data-controls-2026-09-01"`

  - `"mcp-client-2026-11-21"`

  - `"platform-efs-attestation-2026-11-05"`

  - `"resumption-2026-10-08"`

  - `"thinking-display-titles-2026-12-01"`

  - `"user-profiles-billing-2026-10-01"`

## Returns

- `data: array of BetaConnectorRequestBlock`

  - `type: "connector_request_block"`

    Object type. Always `connector_request_block`.

    default: connector_request_block

  - `created_at: string`

    RFC 3339 datetime string: when the block was last set. Setting a block through this API when one is already present leaves this value unchanged; it is updated when an owner again declines the connector with a block in claude.ai.

    format: date-time

  - `directory_connector: BetaDirectoryConnector`

    The blocked directory connector. When the connector directory does not show the listing to the organization, only `id` is set.

    - `type: "directory_connector"`

      Object type. Always `directory_connector`.

      default: directory_connector

    - `id: string`

      Tagged ID of the directory listing (`mcpd_` prefix). The same for every organization; distinct from the `mcpsrv_` ID of an organization's enabled connector.

    - `description: string or null`

      The listing's one-line description; null when the listing gives none, or once delisted.

    - `directory_url: string or null`

      The listing's page in the connector directory on claude.ai; null when the listing has no page yet, or once delisted.

    - `name: string or null`

      The listing's display name as members see it; when the directory no longer lists the connector, the name it last gave it, or null.

    - `url: string or null`

      The origin (`scheme://host[:port]`) of the server's URL, never its path or query; null when the listing has no fixed URL (none, or one chosen at enable time), or once delisted.

- `next_page: string or null`

  Token to pass as `page` in the next request to retrieve the next page of data.
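
Walking every page amounts to feeding `next_page` back in as `page`. A minimal sketch follows, assuming `jq` is installed and that `next_page` is null on the last page; `list_all_blocks` is a hypothetical helper name.

```bash
# Hypothetical helper: prints every block as one compact JSON object per line.
# Assumptions: jq is installed, and next_page is null on the last page.
list_all_blocks() {
  page=''
  while :; do
    # Omit page on the first request; send the cursor on later ones.
    if [ -n "$page" ]; then
      set -- --data-urlencode 'limit=1000' --data-urlencode "page=$page"
    else
      set -- --data-urlencode 'limit=1000'
    fi

    # --fail makes curl exit non-zero on HTTP errors such as 404.
    body=$(curl -sS --fail -G "$@" \
      https://api.anthropic.com/v1/organizations/connector_request_blocks \
      -H 'anthropic-version: 2026-10-21' \
      -H 'anthropic-beta: ce-connectors-2026-09-16' \
      -H "Authorization: Bearer $ANTHROPIC_API_KEY") || return 1

    printf '%s\n' "$body" | jq -c '.data[]'

    # "// empty" yields an empty string for null instead of the text "null".
    page=$(printf '%s\n' "$body" | jq -r '.next_page // empty')
    [ -n "$page" ] || break
  done
}
```

Using the maximum `limit` of 1000 keeps the number of requests low; for example, `list_all_blocks | wc -l` counts the blocks returned.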

## Example

```bash
curl https://api.anthropic.com/v1/organizations/connector_request_blocks \
    -H 'anthropic-version: 2026-10-21' \
    -H 'anthropic-beta: ce-connectors-2026-09-16' \
    -H "Authorization: Bearer $ANTHROPIC_API_KEY"
```

### Response (200)

```json
{
  "data": [
    {
      "created_at": "2019-12-27T18:11:19.117Z",
      "directory_connector": {
        "id": "id",
        "description": "description",
        "directory_url": "directory_url",
        "name": "name",
        "type": "directory_connector",
        "url": "url"
      },
      "type": "connector_request_block"
    }
  ],
  "next_page": "next_page"
}
```
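
A response in this shape can be read with `jq`, keeping in mind that a block is keyed by `directory_connector.id` and that `name` may be null. The sketch below assumes `jq` 1.5 or later is installed; the helper names `summarize_blocks` and `is_blocked` and the `(no name)` placeholder are hypothetical.

```bash
# Hypothetical helper: reads one response page on stdin and prints
# id, name, and created_at as tab-separated columns.
summarize_blocks() {
  # "(no name)" is an illustrative fallback for a null or absent name.
  jq -r '.data[]
    | [.directory_connector.id,
       (.directory_connector.name // "(no name)"),
       .created_at]
    | @tsv'
}

# Hypothetical helper: exits 0 if the page on stdin contains a block
# for the directory connector ID given as $1, and non-zero otherwise.
is_blocked() {
  # -e sets a non-zero exit status when the result is false.
  jq -e --arg id "$1" 'any(.data[]; .directory_connector.id == $id)' > /dev/null
}
```

With a response saved to a hypothetical `blocks.json`, run `summarize_blocks < blocks.json`. Both helpers see a single page only, so a negative `is_blocked` result is conclusive only after every page has been checked.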