---
title: List Connector Request Requesters
url: https://platform.claude.com/docs/en/api/beta/organization/connector_requests/requesters/list
---

# List Connector Request Requesters

**GET** `/v1/organizations/connector_requests/{directory_connector_id}/requesters`

List the members who asked for a given directory connector, one entry per request,
newest first.

Only current members' requests are listed. A member who asked again after a decision has
one entry for each request. Entries answered by the same decision share that decision's
`resolution_id`, so filter by `resolution_ids[]` to list the members a decision
answered. Returns `404` when no current member of the organization has asked for the
connector.
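
A minimal sketch of that filter, fetching the first page of entries one decision answered. The function name is hypothetical, and it assumes the array parameter is sent as a `resolution_ids[]=value` pair in the query string.

```bash
# Hypothetical helper: list the requests that one decision answered (first page only).
# Usage: list_requesters_for_resolution <mcpd_ ID> <rsln_ ID>
list_requesters_for_resolution() {
  # Assumption: the array filter is sent as a name[]=value pair.
  # -G moves the --data-urlencode pair into the query string of a GET request.
  curl -sS -G "https://api.anthropic.com/v1/organizations/connector_requests/$1/requesters" \
      --data-urlencode "resolution_ids[]=$2" \
      -H 'anthropic-version: 2026-10-21' \
      -H 'anthropic-beta: ce-connectors-2026-09-16' \
      -H "Authorization: Bearer $ANTHROPIC_API_KEY"
}
```

Passing the filter through `--data-urlencode` rather than writing it into the URL keeps curl from treating the square brackets as a URL glob pattern.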

**Accepted credentials:** an Admin API key with the `read:connectors` or `read:org_audit` scope, or a Compliance Access Key with the `read:compliance_org_data` scope. The `read:compliance_org_data` scope is accepted only while the Compliance API is enabled.

Every request must include the beta header `anthropic-beta: ce-connectors-2026-09-16`. A request without it returns `404`, exactly as if the endpoint did not exist. The Connectors API is in beta and is available to Claude Enterprise organizations only. It is not available to Claude Platform (Claude Console) organizations, or to organizations with HIPAA readiness enabled.
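
Because a missing beta header and a connector nobody has asked for both produce `404`, it helps to send the header unconditionally so it can be ruled out as the cause. A minimal sketch, assuming `ANTHROPIC_API_KEY` holds one of the accepted credentials; the function name and its messages are hypothetical.

```bash
# Hypothetical helper: report how the endpoint responds for one connector.
# Usage: check_requesters <mcpd_ ID>
check_requesters() {
  local code
  # Discard the body and keep only the HTTP status code.
  code=$(curl -sS -o /dev/null -w '%{http_code}' \
      "https://api.anthropic.com/v1/organizations/connector_requests/$1/requesters" \
      -H 'anthropic-version: 2026-10-21' \
      -H 'anthropic-beta: ce-connectors-2026-09-16' \
      -H "Authorization: Bearer $ANTHROPIC_API_KEY") || return 1
  case "$code" in
    200) echo "ok" ;;
    # The beta header is always sent above, so it is not the cause of this 404.
    404) echo "not found: possibly no current member has asked for $1" ;;
    *)   echo "unexpected status $code" ;;
  esac
}
```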

## Path parameters

- `directory_connector_id: string`

  ID of the connector's listing in the connector directory (prefixed `mcpd_`), the same ID as `directory_connector.id` on Connector Requests and Connector Request Blocks.

## Query parameters

- `"actor_ids[]": optional array of string`

  Return only requests from these members (user IDs, prefixed `user_`); at most 100 values.

- `limit: optional number`

  Page size; default 20, max 100.

  default: 20, minimum: 1, maximum: 100

- `organization_id: optional string`

  The organization to read, given as its UUID or its `org_`-prefixed ID. A value that is neither returns a 400.

  A `read:compliance_org_data` or `read:org_audit` key created for all of a parent organization's linked organizations can pass a child organization of that parent, to read it instead of the organization the key was created in. An organization that is not a child of the key's parent, or where the Connectors API is not available, returns a 404.

  Any other key may pass only its own organization's ID here; another organization returns a 404. A key with no organization of its own must always pass `organization_id`.

- `page: optional string`

  Opaque cursor from a previous response's `next_page`.

- `"resolution_ids[]": optional array of string`

  Return only the requests answered by these decisions (`resolution_id` values, prefixed `rsln_`); at most 100 values.

- `"status[]": optional array of BetaConnectorRequestStatus`

  Return only requests with these statuses. Omit to return all statuses.

  - `"approved"`

  - `"denied"`

  - `"pending"`
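
The parameters above can be combined in one call. A minimal sketch that lists pending requests from specific members of one organization. The function name is hypothetical, and it assumes that array parameters are sent as repeated `name[]=value` pairs and that an entry must match every filter to be returned.

```bash
# Hypothetical helper: first page of pending requests from the given members.
# Usage: list_pending_for_members <mcpd_ ID> <organization ID> [user_ ID ...]
list_pending_for_members() {
  local connector_id="$1" org_id="$2" user_id
  shift 2

  # actor_ids[] accepts at most 100 values.
  if [ "$#" -gt 100 ]; then
    echo "at most 100 user IDs per call" >&2
    return 1
  fi

  local args=(
    --data-urlencode "organization_id=$org_id"
    --data-urlencode 'status[]=pending'
    --data-urlencode 'limit=100'
  )
  # Assumption: each array value is sent as its own name[]=value pair.
  for user_id in "$@"; do
    args+=(--data-urlencode "actor_ids[]=$user_id")
  done

  # Assumption: separate filters narrow the result together.
  curl -sS -G "https://api.anthropic.com/v1/organizations/connector_requests/$connector_id/requesters" \
      "${args[@]}" \
      -H 'anthropic-version: 2026-10-21' \
      -H 'anthropic-beta: ce-connectors-2026-09-16' \
      -H "Authorization: Bearer $ANTHROPIC_API_KEY"
}
```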

## Headers

- `"anthropic-beta": array of AnthropicBeta`

  This endpoint is in beta: requests must send `ce-connectors-2026-09-16` in this header.

  - `string`

  - `"computer-use-2024-10-22"`

  - `"computer-use-2025-01-24"`

  - `"output-128k-2025-02-19"`

  - `"mcp-client-2025-04-04"`

  - `"mcp-client-2025-11-20"`

  - `"dev-full-thinking-2025-05-14"`

  - `"interleaved-thinking-2025-05-14"`

  - `"code-execution-2025-05-22"`

  - `"context-1m-2025-08-07"`

  - `"context-management-2025-06-27"`

  - `"model-context-window-exceeded-2025-08-26"`

  - `"fast-mode-2026-02-01"`

  - `"output-300k-2026-03-24"`

  - `"user-profiles-2026-03-24"`

  - `"user-profiles-2026-08-18"`

  - `"user-profiles-2026-09-04"`

  - `"advisor-tool-2026-03-01"`

  - `"managed-agents-2026-04-01"`

  - `"dreaming-2026-04-21"`

  - `"thinking-token-count-2026-05-13"`

  - `"server-side-fallback-2026-06-01"`

  - `"server-side-fallback-2026-07-01"`

  - `"fallback-credit-2026-06-01"`

  - `"fallback-credit-2026-07-01"`

  - `"agent-memory-2026-07-22"`

  - `"mid-conversation-tool-changes-2026-07-01"`

  - `"compact-2026-01-12"`

  - `"computer-use-2025-11-24"`

  - `"mcp-tunnels-2026-06-22"`

  - `"structured-outputs-2025-11-13"`

  - `"task-budgets-2026-03-13"`

  - `"thinking-display-updates-2026-08-18"`

  - `"mid-conversation-output-config-2026-07-01"`

  - `"thinking-binding-controls-2026-08-01"`

  - `"mid-conversation-system-clear-at-2026-08-21"`

  - `"compact-2026-09-04"`

  - `"inline-tools-2026-09-15"`

  - `"mcp-client-2026-09-15"`

  - `"ce-plugins-2026-09-01"`

  - `"spend-limit-reads-2026-09-26"`

  - `"telemetry-destinations-2026-08-11"`

  - `"webhooks-2026-10-07"`

  - `"admin-user-sign-out-2026-10-08"`

  - `"message-threads-2026-08-12"`

  - `"analytics-usage-cost-2026-08-24"`

  - `"experimental-claude-tag-2026-10-21"`

  - `"admin-ip-allowlist-2026-10-22"`

  - `"ce-claude-code-managed-settings-2026-10-06"`

  - `"ce-connectors-2026-09-16"`

  - `"ce-project-tags-2026-10-09"`

  - `"efs-2026-10-01"`

  - `"google-managed-data-controls-2026-09-01"`

  - `"mcp-client-2026-11-21"`

  - `"platform-efs-attestation-2026-11-05"`

  - `"resumption-2026-10-08"`

  - `"thinking-display-titles-2026-12-01"`

  - `"user-profiles-billing-2026-10-01"`

## Returns

- `data: array of BetaConnectorRequestRequester`

  - `type: "connector_request_requester"`

    Object type. Always `connector_request_requester`.

    default: connector_request_requester

  - `actor: BetaConnectorUserActor or BetaConnectorAPIActor`

    The member who asked, as a `user_actor`.

    - `BetaConnectorUserActor object`

      A member of the organization, by identity only: their user ID, name and
      email address.

      - `type: "user_actor"`

        Actor type. Always `user_actor`.

        default: user_actor

      - `email_address: string or null`

        The member's email address; null if the account was deleted.

      - `name: string or null`

        The member's full name; null if not set or the account was deleted.

      - `user_id: string`

        Tagged ID of the user (`user_` prefix).

    - `BetaConnectorAPIActor object`

      The Admin API key that acted, identified by its ID.

      - `type: "api_actor"`

        Actor type. Always `api_actor`.

        default: api_actor

      - `api_key_id: string`

        Tagged ID of the API key (`apikey_` prefix).

  - `created_at: string`

    RFC 3339 datetime string: when the member asked.

    format: date-time

  - `directory_connector_id: string`

    The Connector Request this entry belongs to: the directory connector's ID (prefixed `mcpd_`).

  - `resolution_id: string or null`

    Identifies the decision that answered this request (prefixed `rsln_`). Has the same meaning as a Connector Request's `resolution_id`, and is null in the same cases.

  - `resolved_at: string or null`

    RFC 3339 datetime string: when this request was decided; null while `pending`.

    format: date-time

  - `resolved_by: BetaConnectorRequestResolvedBy or null`

    Who decided this request. Has the same meaning as a Connector Request's `resolved_by`, and is null in the same cases.

    - `BetaConnectorUserActor object`

      A member of the organization, by identity only: their user ID, name and
      email address.

    - `BetaConnectorAPIActor object`

      The Admin API key that acted, identified by its ID.

  - `status: BetaConnectorRequestStatus`

    `pending` until this request is decided, then `approved` or `denied`.

    - `"approved"`

    - `"denied"`

    - `"pending"`

- `next_page: string or null`

  Token to pass as `page` in the next request to retrieve the next page of data.
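
A minimal sketch of walking every page by feeding `next_page` back in as `page`. The function name is hypothetical; it assumes `jq` is installed and that a null `next_page` marks the last page.

```bash
# Hypothetical helper: print every entry, one compact JSON object per line.
# Usage: list_all_requesters <mcpd_ ID>
list_all_requesters() {
  local connector_id="$1" page="" body
  while :; do
    # The page parameter is added only once a cursor has been received.
    # --fail makes curl exit non-zero on HTTP errors, which ends the loop.
    body=$(curl -sS --fail -G \
        "https://api.anthropic.com/v1/organizations/connector_requests/$connector_id/requesters" \
        --data-urlencode 'limit=100' \
        ${page:+--data-urlencode "page=$page"} \
        -H 'anthropic-version: 2026-10-21' \
        -H 'anthropic-beta: ce-connectors-2026-09-16' \
        -H "Authorization: Bearer $ANTHROPIC_API_KEY") || return 1

    printf '%s' "$body" | jq -c '.data[]'

    # Assumption: next_page is null on the last page.
    page=$(printf '%s' "$body" | jq -r '.next_page // empty')
    [ -n "$page" ] || break
  done
}
```

The cursor is opaque, so the loop passes it back unchanged apart from URL encoding.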

## Errors

Any method can also return the general [HTTP errors](https://platform.claude.com/docs/en/api/errors?sdk=http).

Each code below is the value of `error.details.error_code` in the response body.

- `too_many_connector_requests` (HTTP status 400)

  There are more connector requests than this endpoint can read in one call, and retrying will not help. The message says which filter, if any, narrows the call.
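
A minimal sketch of detecting this error so a caller narrows the query instead of retrying it. The function name and its return code `2` are hypothetical; it assumes `jq` is installed and that the message is found at `error.message`.

```bash
# Hypothetical helper: print the response body, or explain a too-broad query.
# Usage: list_requesters_or_explain <mcpd_ ID> [extra curl filter arguments ...]
list_requesters_or_explain() {
  local connector_id="$1" body code
  shift
  body=$(curl -sS -G \
      "https://api.anthropic.com/v1/organizations/connector_requests/$connector_id/requesters" \
      "$@" \
      -H 'anthropic-version: 2026-10-21' \
      -H 'anthropic-beta: ce-connectors-2026-09-16' \
      -H "Authorization: Bearer $ANTHROPIC_API_KEY") || return 1

  # Empty when the body has no error code, as on a successful response.
  code=$(printf '%s' "$body" | jq -r '.error.details.error_code // empty')
  if [ "$code" = "too_many_connector_requests" ]; then
    # Assumption: the text naming a useful filter is at error.message.
    printf '%s' "$body" | jq -r '"do not retry: \(.error.message)"' >&2
    return 2
  fi

  printf '%s\n' "$body"
}
```

If the message names a filter, call the function again with it appended, for example `--data-urlencode 'status[]=pending'`.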

## Example

```bash
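# DIRECTORY_CONNECTOR_ID is the connector's directory ID (prefixed mcpd_).
# ANTHROPIC_API_KEY holds one of the accepted credentials.
curl "https://api.anthropic.com/v1/organizations/connector_requests/$DIRECTORY_CONNECTOR_ID/requesters" \
    -H 'anthropic-version: 2026-10-21' \
    -H 'anthropic-beta: ce-connectors-2026-09-16' \
    -H "Authorization: Bearer $ANTHROPIC_API_KEY"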
```

### Response (200)

```json
{
  "data": [
    {
      "actor": {
        "email_address": "email_address",
        "name": "name",
        "type": "user_actor",
        "user_id": "user_id"
      },
      "created_at": "2019-12-27T18:11:19.117Z",
      "directory_connector_id": "directory_connector_id",
      "resolution_id": "resolution_id",
      "resolved_at": "2019-12-27T18:11:19.117Z",
      "resolved_by": {
        "email_address": "email_address",
        "name": "name",
        "type": "user_actor",
        "user_id": "user_id"
      },
      "status": "approved",
      "type": "connector_request_requester"
    }
  ],
  "next_page": "next_page"
}
```
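
Several fields in this response are nullable, and `resolved_by` can be either actor type. A minimal sketch that handles those cases while reducing each entry to one row. The function name and the `-` placeholder are hypothetical, and it assumes `jq` is installed.

```bash
# Hypothetical helper: read a response on stdin and print tab-separated rows of
# requester, status, and decider.
summarize_requesters() {
  jq -r '
    .data[]
    | [
        # email_address may be null, so fall back to an ID.
        (.actor.email_address // .actor.user_id // .actor.api_key_id),
        .status,
        # Branch on the actor type; "-" stands in for a null resolved_by.
        (.resolved_by
          | if . == null then "-"
            elif .type == "api_actor" then .api_key_id
            else .user_id
            end)
      ]
    | @tsv'
}
```

Pipe the output of the `curl` command into `summarize_requesters` to use it.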