---
title: List Connector Requests
url: https://platform.claude.com/docs/en/api/beta/organization/connector_requests/list
---

# List Connector Requests

**GET** `/v1/organizations/connector_requests`

List the organization's Connector Requests, the most recently requested first.

A Connector Request groups the requests that the organization's members make for one
connector in claude.ai's connector directory. There is one per directory connector
that a current member has asked for. It has no ID of its own and is identified by
`directory_connector.id`. Its `status` is `pending` while any member is waiting for a
decision; otherwise it reports the most recent decision, whether made through this API
or by an owner in claude.ai. When a member asks again after a decision, the same
Connector Request returns to `pending`. Only current members' requests count: when a
member leaves, their requests stop counting, and a Connector Request with no requester
left is no longer returned.
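
The rules above can be sketched as a small local model. This is an illustration of how `status` follows from the members' requests, not the server's implementation; the helper `connector_request_status` and its three arguments are hypothetical.

```bash
# Hypothetical helper that models the status rules; not part of the API.
#   $1: current members who have asked for the connector
#   $2: how many of them are still waiting for a decision
#   $3: the most recent decision (approved or denied)
connector_request_status() {
  if [ "$1" -eq 0 ]; then
    return 1      # no requester left: the Connector Request is not returned
  elif [ "$2" -gt 0 ]; then
    echo pending  # any waiting member outweighs an earlier decision
  else
    echo "$3"     # nobody is waiting: report the most recent decision
  fi
}

connector_request_status 3 1 approved                        # prints "pending"
connector_request_status 3 0 denied                          # prints "denied"
connector_request_status 0 0 approved || echo "not returned" # prints "not returned"
```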

Filters combine, and they are applied again on every page. As a result, a Connector
Request decided while you page through `status[]=pending` drops out of later pages, and
one that a member asks for again while you page can appear twice or be skipped. A
recent decision or block change, made through this API or in claude.ai, may not show
in reads right away.
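
One way to handle repeats is to page through the results and deduplicate on `directory_connector.id`. A minimal sketch, assuming a null `next_page` marks the last page and that cursors contain no JSON escapes; both function names are hypothetical. It reads the JSON with `grep` and `sed` to stay dependency-free, though a JSON tool such as `jq` is sturdier.

```bash
# Hypothetical helper: print the directory connector ID of every pending request.
pending_connector_ids() {
  page=""
  while :; do
    set -- --data-urlencode 'status[]=pending' --data-urlencode 'limit=100'
    if [ -n "$page" ]; then
      set -- "$@" --data-urlencode "page=$page"
    fi
    # -G sends the data arguments as query parameters on a GET request.
    body=$(curl -sS --fail -G "$@" \
      https://api.anthropic.com/v1/organizations/connector_requests \
      -H 'anthropic-version: 2026-10-21' \
      -H 'anthropic-beta: ce-connectors-2026-09-16' \
      -H "Authorization: Bearer $ANTHROPIC_API_KEY") || return 1

    # directory_connector.id is the "id" key whose value starts with mcpd_.
    printf '%s\n' "$body" | grep -o '"id": *"mcpd_[^"]*"' | cut -d '"' -f 4

    # Assumption: a null next_page (no match, so an empty string) ends the listing.
    page=$(printf '%s\n' "$body" | sed -n 's/.*"next_page": *"\([^"]*\)".*/\1/p')
    [ -n "$page" ] || break
  done
}

# Hypothetical helper: keep only the first occurrence of each ID.
unique_pending_connector_ids() {
  ids=$(pending_connector_ids) || return 1
  printf '%s\n' "$ids" | awk 'NF && !seen[$0]++'
}

# Usage (needs ANTHROPIC_API_KEY): unique_pending_connector_ids
```

Deduplicating removes repeats but cannot recover a Connector Request that was skipped; a later pass over the list may pick it up.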

**Accepted credentials:** an Admin API key with the `read:connectors` or `read:org_audit` scope, or a Compliance Access Key with the `read:compliance_org_data` scope. The `read:compliance_org_data` scope is accepted only while the Compliance API is enabled.

Every request must include the beta header `anthropic-beta: ce-connectors-2026-09-16`. A request without it returns `404`, exactly as if the endpoint did not exist. The Connectors API is in beta and is available to Claude Enterprise organizations only. It is not available to Claude Platform (Claude Console) organizations, or to organizations with HIPAA readiness enabled.
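
Because a missing beta header looks the same as a wrong URL, comparing the status code with and without the header can help isolate the cause of a `404`. A minimal sketch, assuming the version and authorization headers from this page's example; the helper `probe_status` is hypothetical.

```bash
# Hypothetical helper: print only the HTTP status code of a one-item list call.
# Any extra arguments are passed through to curl.
probe_status() {
  curl -sS -o /dev/null -w '%{http_code}\n' \
    'https://api.anthropic.com/v1/organizations/connector_requests?limit=1' \
    -H 'anthropic-version: 2026-10-21' \
    -H "Authorization: Bearer $ANTHROPIC_API_KEY" \
    "$@"
}

# Usage (needs ANTHROPIC_API_KEY):
#   probe_status                                                # header missing
#   probe_status -H 'anthropic-beta: ce-connectors-2026-09-16'  # header sent
```

If only the first call returns `404`, the missing header is the likely cause.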

## Query parameters

- `"actor_ids[]": optional array of string`

  Return only the Connector Requests these members asked for (user IDs, prefixed `user_`); at most 100 IDs.

- `"directory_connector_ids[]": optional array of string`

  Return only the Connector Requests for these directory connectors (IDs prefixed `mcpd_`); at most 100 IDs.

- `limit: optional number`

  Page size; default 20, max 100.

  default: 20, minimum: 1, maximum: 100

- `organization_id: optional string`

  The organization to read, given as its UUID or its `org_`-prefixed ID; a value that is neither returns a 400. A `read:compliance_org_data` or `read:org_audit` key created for all of a parent organization's linked organizations can pass a child organization of that parent to read it instead of the organization the key was created in. For such a key, an organization that is not a child of the key's parent, or where the Connectors API is not available, returns a 404. Any other key may pass only its own organization's ID; another organization returns a 404. A key with no organization of its own must always pass `organization_id`.

- `page: optional string`

  Opaque cursor from a previous response's `next_page`.

- `"status[]": optional array of BetaConnectorRequestStatus`

  Return only Connector Requests with these statuses. Omit to return all statuses.

  - `"approved"`

  - `"denied"`

  - `"pending"`
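
The parameters above can be combined in one call. A minimal sketch, assuming array parameters are sent by repeating the key (as in `status[]=pending`) and that a request matches a filter if it matches any of that filter's values; `list_for_members`, `CHILD_ORG_ID`, and the sample user IDs are hypothetical.

```bash
# Hypothetical helper: list pending or denied requests from the given members.
list_for_members() {
  count=$#
  if [ "$count" -lt 1 ] || [ "$count" -gt 100 ]; then
    echo "pass between 1 and 100 user IDs" >&2  # actor_ids[] accepts at most 100
    return 2
  fi

  # Assumption: arrays are sent by repeating the key, once per value.
  for id in "$@"; do
    set -- "$@" --data-urlencode "actor_ids[]=$id"
  done
  shift "$count"  # drop the raw IDs, keeping only the curl arguments

  # Hypothetical variable: set it to read a child organization instead.
  if [ -n "${CHILD_ORG_ID:-}" ]; then
    set -- "$@" --data-urlencode "organization_id=$CHILD_ORG_ID"
  fi

  curl -sS -G https://api.anthropic.com/v1/organizations/connector_requests "$@" \
    --data-urlencode 'status[]=pending' \
    --data-urlencode 'status[]=denied' \
    --data-urlencode 'limit=50' \
    -H 'anthropic-version: 2026-10-21' \
    -H 'anthropic-beta: ce-connectors-2026-09-16' \
    -H "Authorization: Bearer $ANTHROPIC_API_KEY"
}

# Usage (hypothetical IDs): list_for_members user_example1 user_example2
```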

## Headers

- `"anthropic-beta": array of AnthropicBeta`

  This endpoint is in beta: requests must send `ce-connectors-2026-09-16` in this header.

  - `string`

  - `"computer-use-2024-10-22"`

  - `"computer-use-2025-01-24"`

  - `"output-128k-2025-02-19"`

  - `"mcp-client-2025-04-04"`

  - `"mcp-client-2025-11-20"`

  - `"dev-full-thinking-2025-05-14"`

  - `"interleaved-thinking-2025-05-14"`

  - `"code-execution-2025-05-22"`

  - `"context-1m-2025-08-07"`

  - `"context-management-2025-06-27"`

  - `"model-context-window-exceeded-2025-08-26"`

  - `"fast-mode-2026-02-01"`

  - `"output-300k-2026-03-24"`

  - `"user-profiles-2026-03-24"`

  - `"user-profiles-2026-08-18"`

  - `"user-profiles-2026-09-04"`

  - `"advisor-tool-2026-03-01"`

  - `"managed-agents-2026-04-01"`

  - `"dreaming-2026-04-21"`

  - `"thinking-token-count-2026-05-13"`

  - `"server-side-fallback-2026-06-01"`

  - `"server-side-fallback-2026-07-01"`

  - `"fallback-credit-2026-06-01"`

  - `"fallback-credit-2026-07-01"`

  - `"agent-memory-2026-07-22"`

  - `"mid-conversation-tool-changes-2026-07-01"`

  - `"compact-2026-01-12"`

  - `"computer-use-2025-11-24"`

  - `"mcp-tunnels-2026-06-22"`

  - `"structured-outputs-2025-11-13"`

  - `"task-budgets-2026-03-13"`

  - `"thinking-display-updates-2026-08-18"`

  - `"mid-conversation-output-config-2026-07-01"`

  - `"thinking-binding-controls-2026-08-01"`

  - `"mid-conversation-system-clear-at-2026-08-21"`

  - `"compact-2026-09-04"`

  - `"inline-tools-2026-09-15"`

  - `"mcp-client-2026-09-15"`

  - `"ce-plugins-2026-09-01"`

  - `"spend-limit-reads-2026-09-26"`

  - `"telemetry-destinations-2026-08-11"`

  - `"webhooks-2026-10-07"`

  - `"admin-user-sign-out-2026-10-08"`

  - `"message-threads-2026-08-12"`

  - `"analytics-usage-cost-2026-08-24"`

  - `"experimental-claude-tag-2026-10-21"`

  - `"admin-ip-allowlist-2026-10-22"`

  - `"ce-claude-code-managed-settings-2026-10-06"`

  - `"ce-connectors-2026-09-16"`

  - `"ce-project-tags-2026-10-09"`

  - `"efs-2026-10-01"`

  - `"google-managed-data-controls-2026-09-01"`

  - `"mcp-client-2026-11-21"`

  - `"platform-efs-attestation-2026-11-05"`

  - `"resumption-2026-10-08"`

  - `"thinking-display-titles-2026-12-01"`

  - `"user-profiles-billing-2026-10-01"`

## Returns

- `data: array of BetaConnectorRequest`

  - `type: "connector_request"`

    Object type. Always `connector_request`.

    default: connector_request

  - `blocked: boolean`

    Whether a Connector Request Block is set on the connector, so that members cannot ask for it.

  - `connector_id: string or null`

    ID of the organization's Connector for this listing (prefixed `mcpsrv_`), however it was added; null while the organization has none, including after it has removed one.

  - `created_at: string`

    RFC 3339 datetime string: when the earliest of the Connector Request's current requesters asked.

    format: date-time

  - `directory_connector: BetaDirectoryConnector`

    The directory connector the members asked for.

    - `type: "directory_connector"`

      Object type. Always `directory_connector`.

      default: directory_connector

    - `id: string`

      Tagged ID of the directory listing (`mcpd_` prefix). The same for every organization; distinct from the `mcpsrv_` ID an organization's enabled connector has.

    - `description: string or null`

      The listing's one-line description; null when the listing gives none, or once delisted.

    - `directory_url: string or null`

      The listing's page in the connector directory on claude.ai; null when the listing has no page yet, or once delisted.

    - `name: string or null`

      The listing's display name as members see it; once the directory no longer lists the connector, the last name the directory gave it, or null.

    - `url: string or null`

      The origin (`scheme://host[:port]`) of the server's URL, never its path or query; null when the listing has no fixed URL (it has none, or the URL is chosen at enable time), or once delisted.

  - `latest_requested_at: string`

    RFC 3339 datetime string: when a member most recently asked.

    format: date-time

  - `resolution_id: string or null`

    Identifies the decision that `status` reports (prefixed `rsln_`); it is the same for every requester that the decision answered. null while `pending`, or when the decision predates decision identifiers.

  - `resolved_at: string or null`

    RFC 3339 datetime string: when the decision that `status` reports was made; null while `pending`.

    format: date-time

  - `resolved_by: BetaConnectorRequestResolvedBy or null`

    Who made the decision that `status` reports: an `api_actor` for an Admin API key (still identified after the key is deleted), or a `user_actor` for an owner in claude.ai. null while `pending`, when the deciding owner has left the organization or deleted their account, or when Anthropic enabled the connector.

    - `BetaConnectorUserActor object`

      A member of the organization, by identity only: their user ID, name and
      email address.

      - `type: "user_actor"`

        Actor type. Always `user_actor`.

        default: user_actor

      - `email_address: string or null`

        The member's email address; null if the account was deleted.

      - `name: string or null`

        The member's full name; null if not set or the account was deleted.

      - `user_id: string`

        Tagged ID of the user (`user_` prefix).

    - `BetaConnectorAPIActor object`

      The Admin API key that acted, identified by its ID.

      - `type: "api_actor"`

        Actor type. Always `api_actor`.

        default: api_actor

      - `api_key_id: string`

        Tagged ID of the API key (`apikey_` prefix).

  - `status: BetaConnectorRequestStatus`

    `pending` while any member is waiting for a decision; otherwise the most recent decision, `approved` or `denied`, whether made through this API or in claude.ai. It reports the requests, not whether the connector is enabled now.

    - `"approved"`

    - `"denied"`

    - `"pending"`

- `next_page: string or null`

  Token to provide as `page` in the subsequent request to retrieve the next page of data.
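
Several of these fields are nullable, and the shape of `resolved_by` depends on its `type`. A minimal sketch of reading them, assuming `jq` is installed; the helper `summarize_requests` and the `none` and `-` placeholders are hypothetical.

```bash
# Hypothetical helper: read a response on stdin and print one tab-separated row
# per Connector Request: directory connector, status, Connector, decider.
summarize_requests() {
  jq -r '
    .data[]
    | [
        .directory_connector.id,
        .status,
        (.connector_id // "none"),  # null while the organization has no Connector
        (if .resolved_by == null then "-"
         elif .resolved_by.type == "api_actor" then .resolved_by.api_key_id
         else .resolved_by.user_id
         end)
      ]
    | @tsv
  '
}

# Usage (hypothetical file name): summarize_requests < response.json
```

The row keeps `status` and `connector_id` separate because `status` reports the requests, not whether the connector is enabled now.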

## Errors

Any method can also return the general [HTTP errors](https://platform.claude.com/docs/en/api/errors?sdk=http).

Each code below is the value of `error.details.error_code` in the response body.

- `too_many_connector_requests` (HTTP status 400)

  There are more connector requests than this endpoint can read in one call, and retrying will not help. The message says which filter, if any, narrows the call.
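
Since retrying does not help, a client may want to single out this code rather than treat it as a transient failure. A minimal sketch, assuming a text match on `error_code` is enough to recognize the error; the helper `list_requests` and its exit statuses are hypothetical.

```bash
# Hypothetical helper: extra arguments (for example, filters) are passed to curl.
# Exit status (an assumption of this sketch): 0 success, 3 narrow the call, 1 other.
list_requests() {
  # -w appends the HTTP status code on its own line after the body.
  response=$(curl -sS -G -w '\n%{http_code}' \
    https://api.anthropic.com/v1/organizations/connector_requests \
    -H 'anthropic-version: 2026-10-21' \
    -H 'anthropic-beta: ce-connectors-2026-09-16' \
    -H "Authorization: Bearer $ANTHROPIC_API_KEY" \
    "$@") || return 1
  http_status=$(printf '%s\n' "$response" | tail -n 1)
  body=$(printf '%s\n' "$response" | sed '$d')

  if [ "$http_status" = 200 ]; then
    printf '%s\n' "$body"
    return 0
  fi

  printf '%s\n' "$body" >&2  # the message says which filter, if any, narrows the call
  if [ "$http_status" = 400 ] &&
    printf '%s\n' "$body" | grep -q '"error_code": *"too_many_connector_requests"'; then
    return 3  # do not retry unchanged
  fi
  return 1
}

# Usage: list_requests --data-urlencode 'status[]=pending'
```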

## Example

```bash
curl https://api.anthropic.com/v1/organizations/connector_requests \
    -H 'anthropic-version: 2026-10-21' \
    -H 'anthropic-beta: ce-connectors-2026-09-16' \
    -H "Authorization: Bearer $ANTHROPIC_API_KEY"
```

### Response (200)

```json
{
  "data": [
    {
      "blocked": true,
      "connector_id": "connector_id",
      "created_at": "2019-12-27T18:11:19.117Z",
      "directory_connector": {
        "id": "id",
        "description": "description",
        "directory_url": "directory_url",
        "name": "name",
        "type": "directory_connector",
        "url": "url"
      },
      "latest_requested_at": "2019-12-27T18:11:19.117Z",
      "resolution_id": "resolution_id",
      "resolved_at": "2019-12-27T18:11:19.117Z",
      "resolved_by": {
        "email_address": "email_address",
        "name": "name",
        "type": "user_actor",
        "user_id": "user_id"
      },
      "status": "approved",
      "type": "connector_request"
    }
  ],
  "next_page": "next_page"
}
```