---
title: List Connectors
url: https://platform.claude.com/docs/en/api/beta/organization/connectors/list
---

# List Connectors

**GET** `/v1/organizations/connectors`

List the organization's Connectors, the most recently added first.

A Connector is a remote MCP server added to the organization for its members. It can be
added from the connector directory in claude.ai, as a custom connector by URL, by approving
a Connector Request, or by Anthropic (see `created_by`). Removed connectors are not
listed. `enabled` is the owner's on/off switch. `tool_policies` holds the highest
permission the owner lets members allow for each tool, with `*` as the connector-wide
default. The List Connector RBAC Roles endpoint returns what each RBAC Role grants for a
connector.
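
The sketch below shows one way to read `tool_policies` for a single tool with `jq`. The lookup order is an assumption: a `*` entry of `blocked` (the connector is switched off) wins, then the tool's own entry, then the `*` entry, and a tool matched by neither is treated as `allow`. The function name `max_permission_for` and the tool names are hypothetical.

```bash
# Hypothetical helper: reads one connector object on stdin and prints the
# highest permission members may choose for the tool named in $1.
# Assumed precedence: blocked "*" > the tool's own entry > "*" > "allow".
max_permission_for() {
  jq -r --arg tool "$1" '
    (.tool_policies | map({(.tool_name): .max_permission}) | add // {}) as $policy
    | if $policy["*"] == "blocked" then "blocked"
      else $policy[$tool] // $policy["*"] // "allow"
      end
  '
}

# Trimmed sample connector; the tool name "delete_item" is hypothetical.
connector='{"tool_policies": [
  {"tool_name": "*", "max_permission": "ask"},
  {"tool_name": "delete_item", "max_permission": "blocked"}
]}'

# Usage:
#   max_permission_for delete_item <<<"$connector"   # own entry: blocked
#   max_permission_for search <<<"$connector"        # falls back to "*": ask
```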

**Accepted credentials:** an Admin API key with the `read:connectors` or `read:org_audit` scope, or a Compliance Access Key with the `read:compliance_org_data` scope. The `read:compliance_org_data` scope is accepted only while the Compliance API is enabled.

Every request must include the beta header `anthropic-beta: ce-connectors-2026-09-16`. A request without it returns `404`, exactly as if the endpoint did not exist. The Connectors API is in beta and is available to Claude Enterprise organizations only. It is not available to Claude Platform (Claude Console) organizations, or to organizations with HIPAA readiness enabled.
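
Because a missing beta header looks the same as a missing endpoint, it can help to probe access with the header in place. This is a minimal sketch using the same headers as the Example section; the function name `check_connectors_access` is hypothetical.

```bash
# Hypothetical helper: requests a single connector and reports the HTTP status.
# Expects ANTHROPIC_API_KEY to hold one of the accepted credentials.
check_connectors_access() {
  local http_code
  # -o /dev/null discards the body; -w prints only the status code.
  http_code=$(curl -sS -o /dev/null -w '%{http_code}' \
    'https://api.anthropic.com/v1/organizations/connectors?limit=1' \
    -H 'anthropic-version: 2026-10-21' \
    -H 'anthropic-beta: ce-connectors-2026-09-16' \
    -H "Authorization: Bearer $ANTHROPIC_API_KEY") || return 1

  case "$http_code" in
    200) echo "ok" ;;
    404) echo "not found" ;;
    *) echo "unexpected status: $http_code" ;;
  esac
}

# Usage:
#   check_connectors_access
```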

## Query parameters

- `"created_at[gt]": optional string`

  Only connectors whose `created_at` is after this RFC 3339 timestamp. Can be combined with the other `created_at` bounds.

  format: date-time

- `"created_at[gte]": optional string`

  Only connectors whose `created_at` is at or after this RFC 3339 timestamp. Can be combined with the other `created_at` bounds.

  format: date-time

- `"created_at[lt]": optional string`

  Only connectors whose `created_at` is before this RFC 3339 timestamp. Can be combined with the other `created_at` bounds.

  format: date-time

- `"created_at[lte]": optional string`

  Only connectors whose `created_at` is at or before this RFC 3339 timestamp. Can be combined with the other `created_at` bounds.

  format: date-time

- `"directory_connector_ids[]": optional array of string`

  Only connectors added from these directory listings (IDs prefixed `mcpd_`); at most 100 IDs.

- `enabled: optional boolean`

  Only connectors whose `enabled` switch has this value.

- `installation_source: optional "custom" or "directory"`

  Only connectors added this way: `directory` or `custom`.

  - `"custom"`

  - `"directory"`

- `limit: optional number`

  Page size; default 20, max 100.

  default: 20, minimum: 1, maximum: 100

- `organization_id: optional string`

  The organization to read, given as its UUID or its `org_`-prefixed ID; a value that is neither returns a 400.

  A `read:compliance_org_data` or `read:org_audit` key created for all of a parent organization's linked organizations may pass a child organization of that parent, to read it instead of the organization the key was created in. An organization that is not a child of the key's parent, or where the Connectors API is not available, returns a 404.

  Any other key may pass only its own organization's ID; another organization returns a 404. A key with no organization of its own must always pass `organization_id`.

- `page: optional string`

  Opaque cursor from a previous response's `next_page`.
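
The filters above can be combined in one request. The sketch below lists connectors created in a half-open time range and, optionally, from given directory listings. It assumes the array parameter is sent by repeating `directory_connector_ids[]` once per ID; the function name `list_connectors_between` and the sample IDs are hypothetical.

```bash
# Hypothetical helper: list_connectors_between FROM TO [DIRECTORY_ID...]
# Returns the first page of connectors with FROM <= created_at < TO.
list_connectors_between() {
  local from=$1 to=$2 id
  shift 2

  # --data-urlencode escapes each value, such as the "+" in a UTC offset.
  local query=(
    --data-urlencode "created_at[gte]=$from"
    --data-urlencode "created_at[lt]=$to"
  )
  # Assumption: one "directory_connector_ids[]" pair per ID.
  for id in "$@"; do
    query+=(--data-urlencode "directory_connector_ids[]=$id")
  done

  # -G sends the data as a query string on a GET request.
  curl -sS -G https://api.anthropic.com/v1/organizations/connectors \
    "${query[@]}" \
    -H 'anthropic-version: 2026-10-21' \
    -H 'anthropic-beta: ce-connectors-2026-09-16' \
    -H "Authorization: Bearer $ANTHROPIC_API_KEY"
}

# Usage (the mcpd_ IDs are placeholders):
#   list_connectors_between 2026-07-01T00:00:00Z 2026-08-01T00:00:00Z mcpd_a mcpd_b
```

Pairing `[gte]` with `[lt]` lets consecutive ranges share a boundary without returning the same connector twice.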

## Headers

- `"anthropic-beta": array of AnthropicBeta`

  This endpoint is in beta: requests must send `ce-connectors-2026-09-16` in this header.

  - `string`

  - `"computer-use-2024-10-22"`

  - `"computer-use-2025-01-24"`

  - `"output-128k-2025-02-19"`

  - `"mcp-client-2025-04-04"`

  - `"mcp-client-2025-11-20"`

  - `"dev-full-thinking-2025-05-14"`

  - `"interleaved-thinking-2025-05-14"`

  - `"code-execution-2025-05-22"`

  - `"context-1m-2025-08-07"`

  - `"context-management-2025-06-27"`

  - `"model-context-window-exceeded-2025-08-26"`

  - `"fast-mode-2026-02-01"`

  - `"output-300k-2026-03-24"`

  - `"user-profiles-2026-03-24"`

  - `"user-profiles-2026-08-18"`

  - `"user-profiles-2026-09-04"`

  - `"advisor-tool-2026-03-01"`

  - `"managed-agents-2026-04-01"`

  - `"dreaming-2026-04-21"`

  - `"thinking-token-count-2026-05-13"`

  - `"server-side-fallback-2026-06-01"`

  - `"server-side-fallback-2026-07-01"`

  - `"fallback-credit-2026-06-01"`

  - `"fallback-credit-2026-07-01"`

  - `"agent-memory-2026-07-22"`

  - `"mid-conversation-tool-changes-2026-07-01"`

  - `"compact-2026-01-12"`

  - `"computer-use-2025-11-24"`

  - `"mcp-tunnels-2026-06-22"`

  - `"structured-outputs-2025-11-13"`

  - `"task-budgets-2026-03-13"`

  - `"thinking-display-updates-2026-08-18"`

  - `"mid-conversation-output-config-2026-07-01"`

  - `"thinking-binding-controls-2026-08-01"`

  - `"mid-conversation-system-clear-at-2026-08-21"`

  - `"compact-2026-09-04"`

  - `"inline-tools-2026-09-15"`

  - `"mcp-client-2026-09-15"`

  - `"ce-plugins-2026-09-01"`

  - `"spend-limit-reads-2026-09-26"`

  - `"telemetry-destinations-2026-08-11"`

  - `"webhooks-2026-10-07"`

  - `"admin-user-sign-out-2026-10-08"`

  - `"message-threads-2026-08-12"`

  - `"analytics-usage-cost-2026-08-24"`

  - `"experimental-claude-tag-2026-10-21"`

  - `"admin-ip-allowlist-2026-10-22"`

  - `"ce-claude-code-managed-settings-2026-10-06"`

  - `"ce-connectors-2026-09-16"`

  - `"ce-project-tags-2026-10-09"`

  - `"efs-2026-10-01"`

  - `"google-managed-data-controls-2026-09-01"`

  - `"mcp-client-2026-11-21"`

  - `"platform-efs-attestation-2026-11-05"`

  - `"resumption-2026-10-08"`

  - `"thinking-display-titles-2026-12-01"`

  - `"user-profiles-billing-2026-10-01"`

## Returns

- `data: array of BetaConnector`

  - `type: "connector"`

    Object type. Always `connector`.

    default: connector

  - `id: string`

    Tagged ID of the connector (`mcpsrv_` prefix).

  - `created_at: string`

    RFC 3339 datetime string: when the organization added the connector.

    format: date-time

  - `created_by: BetaConnectorUserActor or BetaConnectorAPIActor or BetaConnectorSystemActor or null`

    Who added the connector: a `user_actor` for a member, an `api_actor` for an Admin API key, or a `system_actor` for an automated Anthropic process (see its `service`). Null when the creator is not known, which happens in two cases: the connector is at the URL of one of the default connectors Anthropic adds to organizations and was added before 2026-07-01 UTC, so either Anthropic or a member may have added it; or, rarely, it was added by an account that no longer exists. A `user_actor`'s `name` and `email_address` are null once the person has left the organization or deleted their account.

    - `BetaConnectorUserActor object`

      A member of the organization, by identity only: their user ID, name and
      email address.

      - `type: "user_actor"`

        Actor type. Always `user_actor`.

        default: user_actor

      - `email_address: string or null`

        The member's email address; null if the member has left the organization or the account was deleted.

      - `name: string or null`

        The member's full name; null if not set, if the member has left the organization, or if the account was deleted.

      - `user_id: string`

        Tagged ID of the user (`user_` prefix).

    - `BetaConnectorAPIActor object`

      The Admin API key that acted, identified by its ID.

      - `type: "api_actor"`

        Actor type. Always `api_actor`.

        default: api_actor

      - `api_key_id: string`

        Tagged ID of the API key (`apikey_` prefix).

    - `BetaConnectorSystemActor object`

      An automated Anthropic process, acting without a member or an API key.

      - `type: "system_actor"`

        Actor type. Always `system_actor`.

        default: system_actor

      - `service: string or null`

        Which Anthropic process acted: `default-connectors`, which adds an organization's default connectors, or `connector-migration`, which turned the organization's earlier Google integrations (Gmail, Google Calendar, Google Drive) into connectors. Always set on a Connector.

  - `directory_connector: BetaDirectoryConnector or null`

    The directory listing the connector was added from; null for a custom connector.

    - `type: "directory_connector"`

      Object type. Always `directory_connector`.

      default: directory_connector

    - `id: string`

      Tagged ID of the directory listing (`mcpd_` prefix). The same for every organization; distinct from the `mcpsrv_` ID an organization's enabled connector has.

    - `description: string or null`

      The listing's one-line description; null when the listing gives none, or once delisted.

    - `directory_url: string or null`

      The listing's page in the connector directory on claude.ai; null when the listing has no page yet, or once delisted.

    - `name: string or null`

      The listing's display name as members see it. Once the directory no longer lists the connector, this is the name the directory last gave it, or null.

    - `url: string or null`

      The origin (`scheme://host[:port]`) of the server's URL, never its path or query; null when the listing has no fixed URL (none, or one chosen at enable time), or once delisted.

  - `enabled: boolean`

    The owner's on/off switch: false exactly when `tool_policies` has a `*` entry of `blocked`.

  - `installation_source: "custom" or "directory"`

    `directory` when added from a directory listing, otherwise `custom`.

    - `"custom"`

    - `"directory"`

  - `managed_auth: boolean`

    Whether managed sign-in through the organization's identity provider is on.

  - `name: string or null`

    Display name; null when it cannot currently be read.

  - `tool_policies: array of BetaConnectorToolPolicy`

    The highest permission the owner lets members allow for each tool. A tool without an entry is unrestricted. The `*` entry comes first, followed by entries ordered by `tool_name`; each name appears once.

    - `max_permission: "allow" or "ask" or "blocked"`

      The highest permission a member may choose for the tool: `allow` (Claude calls it without asking), `ask` (the member approves each call) or `blocked` (the tool cannot be used).

      - `"allow"`

      - `"ask"`

      - `"blocked"`

    - `tool_name: string`

      The tool's name, or `*` for the connector-wide default.

  - `updated_at: string`

    RFC 3339 datetime string: when the connector's name, URL or other settings last changed. Setting a tool restriction alone does not change it.

    format: date-time

  - `updated_by: BetaConnectorUserActor or BetaConnectorAPIActor or null`

    Who last changed the connector's own settings; null if no one has changed them yet, or if Anthropic made the last change. A `user_actor`'s `name` and `email_address` follow the same rule as on `created_by`.

    - `BetaConnectorUserActor object`

      A member of the organization, by identity only: their user ID, name and
      email address.

    - `BetaConnectorAPIActor object`

      The Admin API key that acted, identified by its ID.

  - `url: string or null`

    The origin (`scheme://host[:port]`) of the connector's URL, never its path or query; null when the stored URL has no publishable origin.

- `next_page: string or null`

  Token to pass as `page` in the next request to retrieve the next page of data.
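
To read every connector, a client can feed `next_page` back in as `page` until no token comes back. This is a minimal sketch, assuming `next_page` is null on the last page; the function name `list_all_connectors` is hypothetical, and `jq` parses the response.

```bash
# Hypothetical helper: prints every connector as one JSON object per line.
list_all_connectors() {
  local page='' body query
  while :; do
    # 100 is the largest page size the endpoint accepts.
    query=(--data-urlencode 'limit=100')
    if [ -n "$page" ]; then
      query+=(--data-urlencode "page=$page")
    fi

    # --fail makes curl exit non-zero on an HTTP error status.
    body=$(curl -sS --fail -G https://api.anthropic.com/v1/organizations/connectors \
      "${query[@]}" \
      -H 'anthropic-version: 2026-10-21' \
      -H 'anthropic-beta: ce-connectors-2026-09-16' \
      -H "Authorization: Bearer $ANTHROPIC_API_KEY") || return 1

    jq -c '.data[]' <<<"$body"

    # Assumption: a null next_page marks the last page.
    page=$(jq -r '.next_page // empty' <<<"$body")
    [ -n "$page" ] || break
  done
}

# Usage:
#   list_all_connectors > connectors.jsonl
```

The cursor is opaque, so the loop passes it through unchanged rather than parsing it.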

## Errors

Any method can also return the general [HTTP errors](https://platform.claude.com/docs/en/api/errors?sdk=http).

Each code below is the value of `error.details.error_code` in the response body.

- `too_many_connectors` (HTTP status 400)

  The organization has more connectors than this endpoint can list or, when the `enabled` filter is set, more connector tool restrictions than it can filter by. Retrying the same request will not help. The error message says whether listing without `enabled` would succeed.
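
A caller can check `error.details.error_code` to avoid retrying this error. The sketch below assumes the human-readable text is in `error.message`; the function name `list_by_enabled` and its exit codes are hypothetical.

```bash
# Hypothetical helper: list_by_enabled true|false
# Exit codes (chosen for this sketch): 0 success, 1 other failure,
# 2 too_many_connectors (do not retry the same request).
list_by_enabled() {
  local body error_code
  # No --fail here, so the JSON error body is still available to inspect.
  body=$(curl -sS -G https://api.anthropic.com/v1/organizations/connectors \
    --data-urlencode "enabled=$1" \
    -H 'anthropic-version: 2026-10-21' \
    -H 'anthropic-beta: ce-connectors-2026-09-16' \
    -H "Authorization: Bearer $ANTHROPIC_API_KEY") || return 1

  # jq -e exits non-zero when .error is absent or null.
  if jq -e '.error' <<<"$body" >/dev/null; then
    # Assumption: the message lives at error.message.
    jq -r '.error.message' <<<"$body" >&2
    error_code=$(jq -r '.error.details.error_code // empty' <<<"$body")
    if [ "$error_code" = "too_many_connectors" ]; then
      return 2
    fi
    return 1
  fi

  printf '%s\n' "$body"
}

# Usage:
#   list_by_enabled false
```

If the message says listing without `enabled` would succeed, one option is to drop the filter and select on each connector's `enabled` field client-side.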

## Example

```bash
curl https://api.anthropic.com/v1/organizations/connectors \
    -H 'anthropic-version: 2026-10-21' \
    -H 'anthropic-beta: ce-connectors-2026-09-16' \
    -H "Authorization: Bearer $ANTHROPIC_API_KEY"
```

### Response (200)

```json
{
  "data": [
    {
      "id": "id",
      "created_at": "2019-12-27T18:11:19.117Z",
      "created_by": {
        "email_address": "email_address",
        "name": "name",
        "type": "user_actor",
        "user_id": "user_id"
      },
      "directory_connector": {
        "id": "id",
        "description": "description",
        "directory_url": "directory_url",
        "name": "name",
        "type": "directory_connector",
        "url": "url"
      },
      "enabled": true,
      "installation_source": "custom",
      "managed_auth": true,
      "name": "name",
      "tool_policies": [
        {
          "max_permission": "allow",
          "tool_name": "tool_name"
        }
      ],
      "type": "connector",
      "updated_at": "2019-12-27T18:11:19.117Z",
      "updated_by": {
        "email_address": "email_address",
        "name": "name",
        "type": "user_actor",
        "user_id": "user_id"
      },
      "url": "url"
    }
  ],
  "next_page": "next_page"
}
```
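
`created_by` can be any of three actor types or null, and several fields are nullable, so a consumer usually branches on `type`. This sketch flattens a response of the shape above into tab-separated rows; the function name `summarize_connectors` and the fallback labels are hypothetical.

```bash
# Hypothetical helper: reads a list response on stdin and prints one row per
# connector: id, name, installation_source, enabled, and who added it.
summarize_connectors() {
  jq -r '
    def actor:
      if . == null then "unknown"
      elif .type == "user_actor" then .email_address // .user_id
      elif .type == "api_actor" then .api_key_id
      elif .type == "system_actor" then "anthropic:\(.service)"
      else .type
      end;
    .data[]
    | [.id, (.name // "(unavailable)"), .installation_source,
       (.enabled | tostring), (.created_by | actor)]
    | @tsv
  '
}

# Usage (response.json is a saved response body):
#   summarize_connectors < response.json
```

Falling back to `user_id` keeps the row identifiable when a member's `email_address` is null.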