---
title: List Credentials
url: https://platform.claude.com/docs/en/api/beta/vaults/credentials/list
---

# List Credentials

**GET** `/v1/vaults/{vault_id}/credentials`

Lists the credentials in a vault, newest first, one page at a time.

## Path parameters

- `vault_id: string`

  Identifier of the vault to list credentials for.

## Query parameters

- `include_archived: optional boolean`

  Whether to include archived credentials in the results. Defaults to `false`.

- `limit: optional number`

  Maximum number of credentials to return per page. Defaults to 20, maximum 100.

  format: int32, maximum: 100

- `page: optional string`

  Pagination token. Pass the `next_page` value from a previous [List Credentials](https://platform.claude.com/docs/en/api/beta/vaults/credentials/list?sdk=http) response to get the next page. Omit it to get the first page.
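
A minimal sketch of how the three query parameters might be combined in one request. The function name `list_credentials_page` is hypothetical, and the values `limit=100` and `include_archived=true` are illustrative choices. The URL and headers follow the example on this page, and `ANTHROPIC_API_KEY` is assumed to be set.

```bash
# Hypothetical helper, not part of any official CLI.
# Usage: list_credentials_page VAULT_ID [PAGE_TOKEN]
list_credentials_page() {
    local vault_id="$1"
    local page="${2:-}"

    # Reuse the positional parameters to hold curl's query arguments.
    # Assumption: illustrative values (maximum page size, archived included).
    set -- --data-urlencode 'limit=100' --data-urlencode 'include_archived=true'

    # Send `page` only when a token was given; omitting it returns the first page.
    if [ -n "$page" ]; then
        set -- "$@" --data-urlencode "page=$page"
    fi

    # -G sends the encoded values as the query string of a GET request.
    curl -sS -G "https://api.anthropic.com/v1/vaults/$vault_id/credentials" "$@" \
        -H 'anthropic-version: 2026-10-21' \
        -H 'anthropic-beta: managed-agents-2026-04-01' \
        -H "Authorization: Bearer $ANTHROPIC_API_KEY"
}
```

`--data-urlencode` percent-encodes the token, which matters because a `next_page` value can contain characters such as `=`.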

## Headers

- `"anthropic-version": optional string`

  The version of the Claude API you want to use.

  Read more in the [versioning and version history documentation](https://platform.claude.com/docs/en/api/versioning?sdk=http).

- `"anthropic-beta": optional array of AnthropicBeta`

  This endpoint is in beta: although the header is typed as optional, requests must include `managed-agents-2026-04-01` in it.

  - `string`

  - `"computer-use-2024-10-22"`

  - `"computer-use-2025-01-24"`

  - `"output-128k-2025-02-19"`

  - `"mcp-client-2025-04-04"`

  - `"mcp-client-2025-11-20"`

  - `"dev-full-thinking-2025-05-14"`

  - `"interleaved-thinking-2025-05-14"`

  - `"code-execution-2025-05-22"`

  - `"context-1m-2025-08-07"`

  - `"context-management-2025-06-27"`

  - `"model-context-window-exceeded-2025-08-26"`

  - `"fast-mode-2026-02-01"`

  - `"output-300k-2026-03-24"`

  - `"user-profiles-2026-03-24"`

  - `"user-profiles-2026-08-18"`

  - `"user-profiles-2026-09-04"`

  - `"advisor-tool-2026-03-01"`

  - `"managed-agents-2026-04-01"`

  - `"dreaming-2026-04-21"`

  - `"thinking-token-count-2026-05-13"`

  - `"server-side-fallback-2026-06-01"`

  - `"server-side-fallback-2026-07-01"`

  - `"fallback-credit-2026-06-01"`

  - `"fallback-credit-2026-07-01"`

  - `"agent-memory-2026-07-22"`

  - `"mid-conversation-tool-changes-2026-07-01"`

  - `"compact-2026-01-12"`

  - `"computer-use-2025-11-24"`

  - `"mcp-tunnels-2026-06-22"`

  - `"structured-outputs-2025-11-13"`

  - `"task-budgets-2026-03-13"`

  - `"thinking-display-updates-2026-08-18"`

  - `"mid-conversation-output-config-2026-07-01"`

  - `"thinking-binding-controls-2026-08-01"`

  - `"mid-conversation-system-clear-at-2026-08-21"`

  - `"compact-2026-09-04"`

  - `"inline-tools-2026-09-15"`

  - `"mcp-client-2026-09-15"`

  - `"ce-plugins-2026-09-01"`

  - `"spend-limit-reads-2026-09-26"`

  - `"telemetry-destinations-2026-08-11"`

  - `"webhooks-2026-10-07"`

  - `"admin-user-sign-out-2026-10-08"`

  - `"message-threads-2026-08-12"`

  - `"analytics-usage-cost-2026-08-24"`

  - `"experimental-claude-tag-2026-10-21"`

  - `"admin-ip-allowlist-2026-10-22"`

  - `"ce-claude-code-managed-settings-2026-10-06"`

  - `"ce-connectors-2026-09-16"`

  - `"ce-project-tags-2026-10-09"`

  - `"efs-2026-10-01"`

  - `"google-managed-data-controls-2026-09-01"`

  - `"mcp-client-2026-11-21"`

  - `"platform-efs-attestation-2026-11-05"`

  - `"resumption-2026-10-08"`

  - `"thinking-display-titles-2026-12-01"`

  - `"user-profiles-billing-2026-10-01"`

- `"anthropic-workspace-id": optional string`

  Optional header to select the Workspace for this request. The value is a Workspace ID (for example, `wrkspc_011CZkZaBF1tNoB5wlCeusgy`).

  Needed only when the credential that authenticates the request can act on more than one Workspace. If that credential belongs to a specific Workspace, the header may be omitted; if sent, it must match that Workspace.
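
One way to handle these headers, sketched under the assumption that the Workspace ID lives in an environment variable: always send the version and beta headers, and add `anthropic-workspace-id` only when a value is available. The function name `list_credentials` and the variable name `WORKSPACE_ID` are hypothetical; the other header values follow the example on this page.

```bash
# Hypothetical helper, not part of any official CLI.
# Usage: list_credentials VAULT_ID
list_credentials() {
    local vault_id="$1"

    # Headers sent on every request, including the required beta value.
    set -- -H 'anthropic-version: 2026-10-21' \
        -H 'anthropic-beta: managed-agents-2026-04-01' \
        -H "Authorization: Bearer $ANTHROPIC_API_KEY"

    # Assumption: WORKSPACE_ID is a hypothetical variable holding a wrkspc_ ID.
    # The header is left out entirely when the variable is unset or empty.
    if [ -n "${WORKSPACE_ID:-}" ]; then
        set -- "$@" -H "anthropic-workspace-id: $WORKSPACE_ID"
    fi

    curl -sS "$@" "https://api.anthropic.com/v1/vaults/$vault_id/credentials"
}
```

With this shape, the same call works for a single-Workspace credential (leave `WORKSPACE_ID` unset) and for one that spans several Workspaces (set it before calling).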

## Returns

- `data: optional array of BetaManagedAgentsCredential`

  The credentials on this page, newest first.

  - `type: "vault_credential"`

  - `id: string`

    The unique ID of the credential (`vcrd_...`).

  - `archived_at: string or null`

    When the credential was archived. Null if not archived.

    format: date-time

  - `auth: BetaManagedAgentsMCPOAuthAuthResponse or BetaManagedAgentsStaticBearerAuthResponse or BetaManagedAgentsEnvironmentVariableAuthResponse`

    Authentication configuration for this credential.

    - `BetaManagedAgentsMCPOAuthAuthResponse object`

      OAuth credential details for an MCP server.

      - `type: "mcp_oauth"`

      - `mcp_server_url: string`

        URL of the MCP server this credential authenticates against.

      - `expires_at: optional string or null`

        When the credential's access token expires, in RFC 3339 format. Absent if the expiry isn't known.

        format: date-time

      - `refresh: optional BetaManagedAgentsMCPOAuthRefreshResponse or null`

        Refresh token configuration, if the credential supports token refresh.

        - `client_id: string`

          The OAuth client ID used when refreshing the access token.

        - `token_endpoint: string`

          Token endpoint URL used to refresh the access token.

        - `token_endpoint_auth: BetaManagedAgentsTokenEndpointAuthNoneResponse or BetaManagedAgentsTokenEndpointAuthBasicResponse or BetaManagedAgentsTokenEndpointAuthPostResponse`

          - `BetaManagedAgentsTokenEndpointAuthNoneResponse object`

            Token endpoint requires no client authentication.

            - `type: "none"`

          - `BetaManagedAgentsTokenEndpointAuthBasicResponse object`

            Token endpoint uses HTTP Basic authentication with client credentials.

            - `type: "client_secret_basic"`

          - `BetaManagedAgentsTokenEndpointAuthPostResponse object`

            Token endpoint uses POST body authentication with client credentials.

            - `type: "client_secret_post"`

        - `resource: optional string or null`

          OAuth resource indicator.

        - `scope: optional string or null`

          OAuth scope for the refresh request.

    - `BetaManagedAgentsStaticBearerAuthResponse object`

      Static bearer token credential details for an MCP server.

      - `type: "static_bearer"`

      - `mcp_server_url: string`

        URL of the MCP server this credential authenticates against.

    - `BetaManagedAgentsEnvironmentVariableAuthResponse object`

      Environment variable credential details. The secret value is never returned.

      - `type: "environment_variable"`

      - `injection_location: BetaManagedAgentsInjectionLocationResponse`

        Where in the outbound request the secret value is substituted.

        - `body: boolean`

          Whether the placeholder is substituted in the request body.

        - `header: boolean`

          Whether the placeholder is substituted in request header values.

      - `networking: BetaManagedAgentsUnrestrictedCredentialNetworkingResponse or BetaManagedAgentsLimitedCredentialNetworkingResponse`

        The outbound hosts for which the secret value is substituted.

        - `BetaManagedAgentsUnrestrictedCredentialNetworkingResponse object`

          The secret is substituted on requests to any host that the session's Environment network policy allows egress to.

          - `type: "unrestricted"`

        - `BetaManagedAgentsLimitedCredentialNetworkingResponse object`

          The secret is substituted only on requests to the listed hosts.

          - `type: "limited"`

          - `allowed_hosts: array of string`

            The destination hosts whose outbound requests have the credential's secret substituted into them.

            An entry without a wildcard matches the request host exactly. A wildcard entry such as `*.example.com` matches any subdomain of `example.com` but not `example.com` itself.

      - `secret_name: string`

        Name of the environment variable.

  - `created_at: string`

    When the credential was created, in RFC 3339 format.

    format: date-time

  - `metadata: map[string]`

    Arbitrary key-value metadata attached to the credential.

  - `updated_at: string`

    When the credential was last updated, in RFC 3339 format.

    format: date-time

  - `vault_id: string`

    Identifier of the vault this credential belongs to.

  - `display_name: optional string or null`

    Human-readable name for the credential.

- `next_page: optional string or null`

  Pagination token for the next page, or null if there are no more results.
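
The `allowed_hosts` matching rule for `limited` networking can be sketched as a small local check. This illustrates the rule as described, not the service's implementation: the function name `host_allowed` is hypothetical.

```bash
# Hypothetical helper that illustrates the allowed_hosts rule.
# Usage: host_allowed HOST ENTRY...
# Returns 0 if HOST matches any entry, 1 otherwise.
host_allowed() {
    local host="$1"
    local entry suffix
    shift
    for entry in "$@"; do
        case $entry in
            '*.'*)
                # Wildcard entry: "*.example.com" becomes the suffix ".example.com".
                suffix=${entry#?}
                # Require at least one character before the suffix, so the bare
                # domain does not match.
                case $host in
                    ?*"$suffix") return 0 ;;
                esac
                ;;
            "$host")
                # Plain entry: exact match.
                return 0
                ;;
        esac
    done
    return 1
}
```

For example, `host_allowed api.example.com '*.example.com'` succeeds, while `host_allowed example.com '*.example.com'` fails. Covering both the bare domain and its subdomains takes two entries: `example.com` and `*.example.com`.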

## Example

```bash
curl https://api.anthropic.com/v1/vaults/$VAULT_ID/credentials \
    -H 'anthropic-version: 2026-10-21' \
    -H 'anthropic-beta: managed-agents-2026-04-01' \
    -H "Authorization: Bearer $ANTHROPIC_API_KEY"
```

### Response (200)

```json
{
  "data": [
    {
      "id": "vcrd_011CZkZEMt8gZan2iYPQfSkw",
      "archived_at": null,
      "auth": {
        "mcp_server_url": "https://example-server.modelcontextprotocol.io/sse",
        "type": "static_bearer"
      },
      "created_at": "2026-03-15T10:00:00Z",
      "metadata": {
        "environment": "production"
      },
      "type": "vault_credential",
      "updated_at": "2026-03-15T10:00:00Z",
      "vault_id": "vlt_011CZkZDLs7fYzm1hXNPeRjv",
      "display_name": "Example credential"
    }
  ],
  "next_page": "page_MjAyNS0wNS0xNFQwMDowMDowMFo="
}
```
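
Because this response carries a non-null `next_page`, more results remain. A minimal sketch of walking every page, assuming `jq` is installed and `ANTHROPIC_API_KEY` is set: it prints one tab-separated line per credential and branches on `auth.type`, since MCP credentials have an `mcp_server_url` while environment variable credentials have a `secret_name`. The function name `list_all_credentials` is hypothetical.

```bash
# Hypothetical helper, not part of any official CLI. Assumes jq is installed.
# Usage: list_all_credentials VAULT_ID
list_all_credentials() {
    local vault_id="$1"
    local page='' body
    while :; do
        # The page argument is added only after the first request.
        body=$(curl -sS --fail -G \
            "https://api.anthropic.com/v1/vaults/$vault_id/credentials" \
            --data-urlencode 'limit=100' \
            ${page:+--data-urlencode "page=$page"} \
            -H 'anthropic-version: 2026-10-21' \
            -H 'anthropic-beta: managed-agents-2026-04-01' \
            -H "Authorization: Bearer $ANTHROPIC_API_KEY") || return 1

        # Print id, auth type, and the field that identifies the target.
        # data is optional, so fall back to an empty array.
        printf '%s\n' "$body" | jq -r '
            (.data // [])[]
            | [.id, .auth.type,
               (if .auth.type == "environment_variable"
                then .auth.secret_name
                else .auth.mcp_server_url end)]
            | @tsv'

        # A null or missing next_page yields an empty string and ends the loop.
        page=$(printf '%s\n' "$body" | jq -r '.next_page // empty')
        [ -n "$page" ] || break
    done
}
```

The loop stops on `next_page` rather than on the number of items returned, and `--fail` makes an HTTP error end the walk instead of being parsed as a page.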

## Example (Claude Platform on AWS)

```bash
curl https://aws-external-anthropic.$AWS_REGION.api.aws/v1/vaults/$VAULT_ID/credentials \
    -H 'anthropic-version: 2026-10-21' \
    -H 'anthropic-beta: managed-agents-2026-04-01' \
    --aws-sigv4 "aws:amz:$AWS_REGION:aws-external-anthropic" \
    --user "$AWS_ACCESS_KEY_ID:$AWS_SECRET_ACCESS_KEY" \
    -H "x-amz-security-token: $AWS_SESSION_TOKEN" \
    -H "anthropic-workspace-id: $ANTHROPIC_AWS_WORKSPACE_ID"
```

## Example (Google Cloud, Anthropic managed)

```bash
curl https://claude.googleapis.com/v1/projects/$ANTHROPIC_GOOGLE_CLOUD_PROJECT/locations/global/workspaces/$ANTHROPIC_GOOGLE_CLOUD_WORKSPACE_ID/invoke/v1/vaults/$VAULT_ID/credentials \
    -H 'anthropic-version: 2026-10-21' \
    -H 'anthropic-beta: managed-agents-2026-04-01' \
    -H "Authorization: Bearer $(gcloud auth application-default print-access-token)"
```