---
title: List Deployment Runs
url: https://platform.claude.com/docs/en/api/beta/deployment_runs/list
---

# List Deployment Runs

**GET** `/v1/deployment_runs`

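Returns a paginated list of deployment runs in the workspace, optionally filtered by deployment, creation time, outcome, or trigger type.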

## Query parameters

- `"created_at[gt]": optional string`

  Return runs created strictly after this time (exclusive).

  format: date-time

- `"created_at[gte]": optional string`

  Return runs created at or after this time (inclusive).

  format: date-time

- `"created_at[lt]": optional string`

  Return runs created strictly before this time (exclusive).

  format: date-time

- `"created_at[lte]": optional string`

  Return runs created at or before this time (inclusive).

  format: date-time

- `deployment_id: optional string`

  Filter to a specific deployment. Omit to list runs across all deployments in the workspace. Filtering by a non-existent `deployment_id` returns 200 with an empty `data` array.

- `has_error: optional boolean`

  Filter by outcome: `true` returns runs with a non-null `error`, and `false` returns runs with a non-null `session_id`. Omit to return all runs.

- `limit: optional number`

  Maximum results per page. Default 20, maximum 1000.

  format: int32, maximum: 1000

- `page: optional string`

  Opaque pagination cursor. Pass the `next_page` value from the previous response. Invalid or expired cursors return 400.

- `trigger_type: optional BetaManagedAgentsTriggerType`

  Filter runs by what triggered them. Omit to return all runs.

  - `"schedule"`

    The run was fired by the deployment's cron schedule.

  - `"manual"`

    The run was started manually by creating a session directly against the deployment.
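
As a minimal sketch of combining these parameters, the function below requests failed scheduled runs for one deployment within a time window. The function name `list_failed_scheduled_runs` is hypothetical.

```bash
# Hypothetical helper: list failed, schedule-triggered runs in [start, end).
# Usage: list_failed_scheduled_runs DEPLOYMENT_ID START END
list_failed_scheduled_runs() {
  # -G moves the data fields into the query string of a GET request.
  # --data-urlencode encodes only the value.
  curl -sS -G https://api.anthropic.com/v1/deployment_runs \
    -H 'anthropic-version: 2026-10-21' \
    -H 'anthropic-beta: managed-agents-2026-04-01' \
    -H "Authorization: Bearer $ANTHROPIC_API_KEY" \
    --data-urlencode "deployment_id=$1" \
    --data-urlencode "created_at[gte]=$2" \
    --data-urlencode "created_at[lt]=$3" \
    -d has_error=true \
    -d trigger_type=schedule \
    -d limit=100
}
```

Pairing the inclusive `created_at[gte]` with the exclusive `created_at[lt]` gives a half-open window, so back-to-back windows neither skip nor double-count a run created exactly on a boundary.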

## Headers

- `"anthropic-version": optional string`

  The version of the Claude API you want to use.

  See [versioning and version history](https://platform.claude.com/docs/en/api/versioning?sdk=http) for details.

- `"anthropic-beta": optional array of AnthropicBeta`

  This endpoint is in beta: requests must send `managed-agents-2026-04-01` in this header.

  - `string`

  - `"computer-use-2024-10-22"`

  - `"computer-use-2025-01-24"`

  - `"output-128k-2025-02-19"`

  - `"mcp-client-2025-04-04"`

  - `"mcp-client-2025-11-20"`

  - `"dev-full-thinking-2025-05-14"`

  - `"interleaved-thinking-2025-05-14"`

  - `"code-execution-2025-05-22"`

  - `"context-1m-2025-08-07"`

  - `"context-management-2025-06-27"`

  - `"model-context-window-exceeded-2025-08-26"`

  - `"fast-mode-2026-02-01"`

  - `"output-300k-2026-03-24"`

  - `"user-profiles-2026-03-24"`

  - `"user-profiles-2026-08-18"`

  - `"user-profiles-2026-09-04"`

  - `"advisor-tool-2026-03-01"`

  - `"managed-agents-2026-04-01"`

  - `"dreaming-2026-04-21"`

  - `"thinking-token-count-2026-05-13"`

  - `"server-side-fallback-2026-06-01"`

  - `"server-side-fallback-2026-07-01"`

  - `"fallback-credit-2026-06-01"`

  - `"fallback-credit-2026-07-01"`

  - `"agent-memory-2026-07-22"`

  - `"mid-conversation-tool-changes-2026-07-01"`

  - `"compact-2026-01-12"`

  - `"computer-use-2025-11-24"`

  - `"mcp-tunnels-2026-06-22"`

  - `"structured-outputs-2025-11-13"`

  - `"task-budgets-2026-03-13"`

  - `"thinking-display-updates-2026-08-18"`

  - `"mid-conversation-output-config-2026-07-01"`

  - `"thinking-binding-controls-2026-08-01"`

  - `"mid-conversation-system-clear-at-2026-08-21"`

  - `"compact-2026-09-04"`

  - `"inline-tools-2026-09-15"`

  - `"mcp-client-2026-09-15"`

  - `"ce-plugins-2026-09-01"`

  - `"spend-limit-reads-2026-09-26"`

  - `"telemetry-destinations-2026-08-11"`

  - `"webhooks-2026-10-07"`

  - `"admin-user-sign-out-2026-10-08"`

  - `"message-threads-2026-08-12"`

  - `"analytics-usage-cost-2026-08-24"`

  - `"experimental-claude-tag-2026-10-21"`

  - `"admin-ip-allowlist-2026-10-22"`

  - `"ce-claude-code-managed-settings-2026-10-06"`

  - `"ce-connectors-2026-09-16"`

  - `"ce-project-tags-2026-10-09"`

  - `"efs-2026-10-01"`

  - `"google-managed-data-controls-2026-09-01"`

  - `"mcp-client-2026-11-21"`

  - `"platform-efs-attestation-2026-11-05"`

  - `"resumption-2026-10-08"`

  - `"thinking-display-titles-2026-12-01"`

  - `"user-profiles-billing-2026-10-01"`

- `"anthropic-workspace-id": optional string`

  Optional header to select the Workspace for this request. The value is a Workspace ID (for example, `wrkspc_011CZkZaBF1tNoB5wlCeusgy`).

  Only needed for credentials that can act on more than one Workspace. A credential that belongs to a specific Workspace may omit it; if sent, it must match that Workspace.
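
The header rules above can be sketched as a small wrapper that always sends the required beta value and adds `anthropic-workspace-id` only when a Workspace is chosen. The function name `claude_get` and the variable `ANTHROPIC_WORKSPACE_ID` are hypothetical names introduced for this example.

```bash
# Hypothetical helper: send a GET request with this endpoint's headers.
# Usage: claude_get /v1/deployment_runs
claude_get() {
  local endpoint="$1"

  # Reuse the positional parameters as the list of curl header arguments.
  set -- \
    -H 'anthropic-version: 2026-10-21' \
    -H 'anthropic-beta: managed-agents-2026-04-01' \
    -H "Authorization: Bearer $ANTHROPIC_API_KEY"

  # ANTHROPIC_WORKSPACE_ID is a hypothetical variable; when it is unset or
  # empty, the workspace header is omitted.
  if [ -n "${ANTHROPIC_WORKSPACE_ID:-}" ]; then
    set -- "$@" -H "anthropic-workspace-id: $ANTHROPIC_WORKSPACE_ID"
  fi

  curl -sS "$@" "https://api.anthropic.com$endpoint"
}
```

Leaving the variable unset suits a credential that belongs to a single Workspace, since a mismatched value is not allowed.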

## Returns

- `data: array of BetaManagedAgentsDeploymentRun`

  List of deployment runs.

  - `type: "deployment_run"`

  - `id: string`

    Unique identifier for this run (`drun_...`).

  - `agent: BetaManagedAgentsAgentReference`

    Snapshot of the agent at fire time. Always fully resolved, because deployments pin both the agent and its version.

    - `type: "agent"`

    - `id: string`

    - `version: number`

      format: int32

  - `created_at: string`

    Time this run record was persisted.

    format: date-time

  - `deployment_id: string`

    ID of the deployment that produced this run.

  - `error: BetaManagedAgentsEnvironmentArchivedRunErrorObject or BetaManagedAgentsAgentArchivedRunErrorObject or BetaManagedAgentsEnvironmentNotFoundRunErrorObject or 13 more or null`

    Populated on creation failure. Null on success. Exactly one of `session_id` or `error` is non-null.

    - `BetaManagedAgentsEnvironmentArchivedRunErrorObject object`

      The deployment's environment was archived.

      - `type: "environment_archived_error"`

      - `message: string`

        Human-readable error description.

    - `BetaManagedAgentsAgentArchivedRunErrorObject object`

      The deployment's agent was archived.

      - `type: "agent_archived_error"`

      - `message: string`

        Human-readable error description.

    - `BetaManagedAgentsEnvironmentNotFoundRunErrorObject object`

      The deployment's environment no longer exists.

      - `type: "environment_not_found_error"`

      - `message: string`

        Human-readable error description.

    - `BetaManagedAgentsVaultNotFoundRunErrorObject object`

      A vault referenced by the deployment no longer exists.

      - `type: "vault_not_found_error"`

      - `message: string`

        Human-readable error description.

    - `BetaManagedAgentsVaultArchivedRunErrorObject object`

      A vault referenced by the deployment is archived.

      - `type: "vault_archived_error"`

      - `message: string`

        Human-readable error description.

    - `BetaManagedAgentsFileNotFoundRunErrorObject object`

      A file resource referenced by the deployment no longer exists.

      - `type: "file_not_found_error"`

      - `message: string`

        Human-readable error description.

    - `BetaManagedAgentsMemoryStoreArchivedRunErrorObject object`

      A memory store referenced by the deployment is archived.

      - `type: "memory_store_archived_error"`

      - `message: string`

        Human-readable error description.

    - `BetaManagedAgentsSkillNotFoundRunErrorObject object`

      A skill referenced by the deployment's agent no longer exists.

      - `type: "skill_not_found_error"`

      - `message: string`

        Human-readable error description.

    - `BetaManagedAgentsSessionResourceNotFoundRunErrorObject object`

      A referenced resource no longer exists and its kind was not reported.

      - `type: "session_resource_not_found_error"`

      - `message: string`

        Human-readable error description.

    - `BetaManagedAgentsWorkspaceArchivedRunErrorObject object`

      The deployment's workspace was archived.

      - `type: "workspace_archived_error"`

      - `message: string`

        Human-readable error description.

    - `BetaManagedAgentsOrganizationDisabledRunErrorObject object`

      The deployment's organization is disabled.

      - `type: "organization_disabled_error"`

      - `message: string`

        Human-readable error description.

    - `BetaManagedAgentsSessionRateLimitedRunErrorObject object`

      Session creation was rejected due to rate limiting. The schedule keeps firing; subsequent runs may succeed.

      - `type: "session_rate_limited_error"`

      - `message: string`

        Human-readable error description.

    - `BetaManagedAgentsSessionCreationRejectedRunErrorObject object`

      The session create request was rejected with a non-retryable validation error.

      - `type: "session_creation_rejected_error"`

      - `message: string`

        Human-readable error description.

    - `BetaManagedAgentsUnknownRunErrorObject object`

      An unknown or unexpected error caused the run to fail. This is a fallback variant; clients that do not recognize a new error type can match on `message` alone.

      - `type: "unknown_error"`

      - `message: string`

        Human-readable error description.

    - `BetaManagedAgentsSelfHostedResourcesUnsupportedRunErrorObject object`

      The deployment configures resources, but its environment is self-hosted and cannot mount them.

      - `type: "self_hosted_resources_unsupported_error"`

      - `message: string`

        Human-readable error description.

    - `BetaManagedAgentsMCPEgressBlockedRunErrorObject object`

      An MCP server host used by the deployment's agent is blocked by the environment's network policy.

      - `type: "mcp_egress_blocked_error"`

      - `message: string`

        Human-readable error description.

  - `session_id: string or null`

    Populated on success. Null on creation failure. Exactly one of `session_id` or `error` is non-null.

  - `trigger_context: BetaManagedAgentsTriggerContext`

    What triggered this run and trigger-specific metadata.

    - `BetaManagedAgentsScheduleTriggerContext object`

      The run was fired by the deployment's cron schedule.

      - `type: "schedule"`

      - `scheduled_at: string`

        The UTC instant at which the cron expression matched in the configured timezone, before jitter is applied. At most one run is recorded per (`deployment_id`, `scheduled_at`) pair.

        format: date-time

    - `BetaManagedAgentsManualTriggerContext object`

      The run was started manually by creating a session directly against the deployment.

      - `type: "manual"`

- `next_page: optional string or null`

  Opaque cursor for the next page. Null when there are no more results.
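
One way to walk every page is to feed each response's `next_page` back in as `page` until it is null. This is a minimal sketch, assuming `jq` is installed; the function name `list_all_runs` is hypothetical.

```bash
# Hypothetical helper: print every run as one JSON object per line.
# Assumption: jq is available on PATH.
list_all_runs() {
  local cursor='' body
  while :; do
    # Request the largest allowed page; add the cursor after the first call.
    set -- -d limit=1000
    if [ -n "$cursor" ]; then
      set -- "$@" --data-urlencode "page=$cursor"
    fi

    # -f makes curl fail on HTTP errors, such as 400 for an expired cursor.
    body=$(curl -sSf -G https://api.anthropic.com/v1/deployment_runs \
      -H 'anthropic-version: 2026-10-21' \
      -H 'anthropic-beta: managed-agents-2026-04-01' \
      -H "Authorization: Bearer $ANTHROPIC_API_KEY" \
      "$@") || return 1

    printf '%s' "$body" | jq -c '.data[]'

    # A null or missing next_page yields an empty string and ends the loop.
    cursor=$(printf '%s' "$body" | jq -r '.next_page // empty')
    [ -n "$cursor" ] || break
  done
}
```

The cursor is opaque, so the sketch URL-encodes it and passes it back unchanged rather than parsing it.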

## Example

```bash
curl https://api.anthropic.com/v1/deployment_runs \
    -H 'anthropic-version: 2026-10-21' \
    -H 'anthropic-beta: managed-agents-2026-04-01' \
    -H "Authorization: Bearer $ANTHROPIC_API_KEY"
```

### Response (200)

```json
{
  "data": [
    {
      "id": "id",
      "agent": {
        "id": "agent_011CZkYqphY8vELVzwCUpqiQ",
        "type": "agent",
        "version": 1
      },
      "created_at": "2019-12-27T18:11:19.117Z",
      "deployment_id": "deployment_id",
      "error": {
        "message": "message",
        "type": "environment_archived_error"
      },
      "session_id": "session_id",
      "trigger_context": {
        "scheduled_at": "2019-12-27T18:11:19.117Z",
        "type": "schedule"
      },
      "type": "deployment_run"
    }
  ],
  "next_page": "next_page"
}
```
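
Because exactly one of `session_id` or `error` is non-null, and only `schedule` triggers carry `scheduled_at`, a client can reduce each run to a one-line summary. The sketch below assumes `jq` is installed; the function name `summarize_runs` and the `failed:` and `session:` prefixes are hypothetical.

```bash
# Hypothetical helper: read a list response on stdin and print one
# tab-separated row per run: id, trigger type, scheduled time, outcome.
# Assumption: jq is available on PATH.
summarize_runs() {
  jq -r '
    .data[]
    | [
        .id,
        .trigger_context.type,
        # Manual runs have no scheduled_at, so print a dash instead.
        (.trigger_context.scheduled_at // "-"),
        # A non-null error means session creation failed.
        (if .error != null
         then "failed:" + .error.type
         else "session:" + .session_id
         end)
      ]
    | @tsv'
}
```

Piping a response into `summarize_runs` prints `error.type` verbatim instead of matching a fixed list, so an unrecognized error type still appears in the output.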

## Example (Claude Platform on AWS)

```bash
curl "https://aws-external-anthropic.$AWS_REGION.api.aws/v1/deployment_runs" \
    -H 'anthropic-version: 2026-10-21' \
    -H 'anthropic-beta: managed-agents-2026-04-01' \
    --aws-sigv4 "aws:amz:$AWS_REGION:aws-external-anthropic" \
    --user "$AWS_ACCESS_KEY_ID:$AWS_SECRET_ACCESS_KEY" \
    -H "x-amz-security-token: $AWS_SESSION_TOKEN" \
    -H "anthropic-workspace-id: $ANTHROPIC_AWS_WORKSPACE_ID"
```

## Example (Google Cloud, Anthropic managed)

```bash
curl "https://claude.googleapis.com/v1/projects/$ANTHROPIC_GOOGLE_CLOUD_PROJECT/locations/global/workspaces/$ANTHROPIC_GOOGLE_CLOUD_WORKSPACE_ID/invoke/v1/deployment_runs" \
    -H 'anthropic-version: 2026-10-21' \
    -H 'anthropic-beta: managed-agents-2026-04-01' \
    -H "Authorization: Bearer $(gcloud auth application-default print-access-token)"
```