---
title: List Deployments
url: https://platform.claude.com/docs/en/api/beta/deployments/list
---

# List Deployments

**GET** `/v1/deployments`

Returns a paginated list of deployments, optionally filtered by agent, status, and creation time.

## Query parameters

- `agent_id: optional string`

  Filter by agent ID.

- `"created_at[gte]": optional string`

  Return deployments created at or after this time (inclusive).

  format: date-time

- `"created_at[lte]": optional string`

  Return deployments created at or before this time (inclusive).

  format: date-time

- `include_archived: optional boolean`

  When `true`, archived deployments are included. Defaults to `false` (archived deployments are excluded).

- `limit: optional number`

  Maximum results per page. Default 20, maximum 100.

  format: int32, maximum: 100

- `page: optional string`

  Opaque pagination cursor, as returned in `next_page` by a previous response.

- `status: optional BetaManagedAgentsDeploymentStatus`

  Filter by status: `active` or `paused`. Omit for both. To include archived deployments, use `include_archived` instead; the two cannot be combined.

  - `"active"`

    The deployment is active and can run sessions. Archived deployments also report this status; check `archived_at` to distinguish them.

  - `"paused"`

    The deployment is paused. Autonomous triggers are suppressed; manual runs are still permitted.
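
A client can check these constraints before sending a request. The sketch below builds a query string from `status`, `include_archived`, and `limit`, and rejects combinations the parameter descriptions rule out. The helper name `deployments_query` is hypothetical.

```bash
# Hypothetical helper: prints a query string for GET /v1/deployments.
# Usage: deployments_query STATUS INCLUDE_ARCHIVED LIMIT (pass "" to omit one)
deployments_query() {
  want_status=${1-}
  want_archived=${2-}
  want_limit=${3-}
  query=""

  # Only the two documented status values (or none) are accepted.
  case $want_status in
    "" | active | paused) ;;
    *) echo "status must be active or paused" >&2; return 1 ;;
  esac

  # status and include_archived cannot be combined.
  if [ -n "$want_status" ] && [ -n "$want_archived" ]; then
    echo "status and include_archived cannot be combined" >&2
    return 1
  fi

  # The maximum of 100 is documented.
  case $want_limit in
    "") ;;
    *[!0-9]*) echo "limit must be an integer" >&2; return 1 ;;
    *)
      if [ "$want_limit" -gt 100 ]; then
        echo "limit must be at most 100" >&2
        return 1
      fi
      ;;
  esac

  # Append each parameter that was supplied, then drop the leading "&".
  if [ -n "$want_status" ]; then query="$query&status=$want_status"; fi
  if [ -n "$want_archived" ]; then query="$query&include_archived=$want_archived"; fi
  if [ -n "$want_limit" ]; then query="$query&limit=$want_limit"; fi
  printf '%s\n' "${query#&}"
}
```

For example, `deployments_query paused "" 50` prints `status=paused&limit=50`, while `deployments_query paused true ""` fails with a non-zero exit status.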

## Headers

- `"anthropic-version": optional string`

  The version of the Claude API you want to use.

  See [API versioning](https://platform.claude.com/docs/en/api/versioning?sdk=http) for details and the version history.

- `"anthropic-beta": optional array of AnthropicBeta`

  Although the header is typed as optional, this endpoint is in beta, so requests must send `managed-agents-2026-04-01` in it.

  - `string`

  - `"computer-use-2024-10-22"`

  - `"computer-use-2025-01-24"`

  - `"output-128k-2025-02-19"`

  - `"mcp-client-2025-04-04"`

  - `"mcp-client-2025-11-20"`

  - `"dev-full-thinking-2025-05-14"`

  - `"interleaved-thinking-2025-05-14"`

  - `"code-execution-2025-05-22"`

  - `"context-1m-2025-08-07"`

  - `"context-management-2025-06-27"`

  - `"model-context-window-exceeded-2025-08-26"`

  - `"fast-mode-2026-02-01"`

  - `"output-300k-2026-03-24"`

  - `"user-profiles-2026-03-24"`

  - `"user-profiles-2026-08-18"`

  - `"user-profiles-2026-09-04"`

  - `"advisor-tool-2026-03-01"`

  - `"managed-agents-2026-04-01"`

  - `"dreaming-2026-04-21"`

  - `"thinking-token-count-2026-05-13"`

  - `"server-side-fallback-2026-06-01"`

  - `"server-side-fallback-2026-07-01"`

  - `"fallback-credit-2026-06-01"`

  - `"fallback-credit-2026-07-01"`

  - `"agent-memory-2026-07-22"`

  - `"mid-conversation-tool-changes-2026-07-01"`

  - `"compact-2026-01-12"`

  - `"computer-use-2025-11-24"`

  - `"mcp-tunnels-2026-06-22"`

  - `"structured-outputs-2025-11-13"`

  - `"task-budgets-2026-03-13"`

  - `"thinking-display-updates-2026-08-18"`

  - `"mid-conversation-output-config-2026-07-01"`

  - `"thinking-binding-controls-2026-08-01"`

  - `"mid-conversation-system-clear-at-2026-08-21"`

  - `"compact-2026-09-04"`

  - `"inline-tools-2026-09-15"`

  - `"mcp-client-2026-09-15"`

  - `"ce-plugins-2026-09-01"`

  - `"spend-limit-reads-2026-09-26"`

  - `"telemetry-destinations-2026-08-11"`

  - `"webhooks-2026-10-07"`

  - `"admin-user-sign-out-2026-10-08"`

  - `"message-threads-2026-08-12"`

  - `"analytics-usage-cost-2026-08-24"`

  - `"experimental-claude-tag-2026-10-21"`

  - `"admin-ip-allowlist-2026-10-22"`

  - `"ce-claude-code-managed-settings-2026-10-06"`

  - `"ce-connectors-2026-09-16"`

  - `"ce-project-tags-2026-10-09"`

  - `"efs-2026-10-01"`

  - `"google-managed-data-controls-2026-09-01"`

  - `"mcp-client-2026-11-21"`

  - `"platform-efs-attestation-2026-11-05"`

  - `"resumption-2026-10-08"`

  - `"thinking-display-titles-2026-12-01"`

  - `"user-profiles-billing-2026-10-01"`

- `"anthropic-workspace-id": optional string`

  Optional header to select the Workspace for this request. The value is a Workspace ID (for example, `wrkspc_011CZkZaBF1tNoB5wlCeusgy`).

  Only needed for credentials that can act on more than one Workspace. A credential that belongs to a specific Workspace may omit it; if sent, it must match that Workspace.
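
One way to assemble these headers is sketched below: the required beta value is always sent, and the Workspace header appears only when an ID is given. The helper name `deployment_headers` is hypothetical, the version string is taken from this page's curl examples, and several beta values are joined with commas in one header.

```bash
# Hypothetical helper: prints one HTTP header per line.
# Usage: deployment_headers WORKSPACE_ID [EXTRA_BETA...] (pass "" for no Workspace)
deployment_headers() {
  workspace_id=${1-}
  if [ "$#" -gt 0 ]; then shift; fi

  # The required beta value comes first.
  # Additional beta values are comma-separated in one header.
  betas="managed-agents-2026-04-01"
  for beta in "$@"; do
    betas="$betas,$beta"
  done

  printf 'anthropic-version: %s\n' "2026-10-21"
  printf 'anthropic-beta: %s\n' "$betas"

  # Needed only for credentials that can act on more than one Workspace.
  if [ -n "$workspace_id" ]; then
    printf 'anthropic-workspace-id: %s\n' "$workspace_id"
  fi
}
```

The output can be piped into curl 7.55.0 or later with `-H @-`, which reads one header per line from standard input; the authorization header still has to be added separately.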

## Returns

- `data: array of BetaManagedAgentsDeployment`

  List of deployments.

  - `type: "deployment"`

  - `id: string`

    Unique identifier for this deployment.

  - `agent: BetaManagedAgentsAgentReference`

    Reference to the agent this deployment runs, resolved to a concrete version.

    - `type: "agent"`

    - `id: string`

    - `version: number`

      format: int32

  - `archived_at: string or null`

    Time the deployment was archived. Null if not archived.

    format: date-time

  - `async_tools: BetaManagedAgentsSessionAsyncTools`

    Whether the agent can keep working and respond to messages while its tool calls run. Applies to each session created from this deployment.

    - `BetaManagedAgentsSessionAsyncToolsEnabled object`

      The agent can keep working while its tool calls run.

      - `type: "enabled"`

    - `BetaManagedAgentsSessionAsyncToolsDisabled object`

      The agent waits for the results of its tool calls before resuming work.

      - `type: "disabled"`

  - `created_at: string`

    Time the deployment was created.

    format: date-time

  - `description: string or null`

    Description of what the deployment does.

  - `environment_id: string`

    ID of the `environment` where sessions run.

  - `initial_events: array of BetaManagedAgentsDeploymentInitialEvent`

    Events sent to each session immediately after creation.

    - `BetaManagedAgentsDeploymentUserMessageEvent object`

      A user message sent to the session.

      - `type: "user.message"`

      - `content: array of BetaManagedAgentsTextBlock or BetaManagedAgentsImageBlock or BetaManagedAgentsDocumentBlock or BetaManagedAgentsRedactedBlock`

        Array of content blocks for the user message.

        - `BetaManagedAgentsTextBlock object`

          Regular text content.

          - `type: "text"`

          - `text: string`

            The text content.

            minLength: 1

        - `BetaManagedAgentsImageBlock object`

          Image content specified directly as base64 data, or referenced by URL or file ID.

          - `type: "image"`

          - `source: BetaManagedAgentsBase64ImageSource or BetaManagedAgentsURLImageSource or BetaManagedAgentsFileImageSource`

            The source of the image data.

            - `BetaManagedAgentsBase64ImageSource object`

              Base64-encoded image data.

              - `type: "base64"`

              - `data: string`

                Base64-encoded image data.

                minLength: 1

              - `media_type: string`

                MIME type of the image (e.g., "image/png", "image/jpeg", "image/gif", "image/webp").

                minLength: 1

            - `BetaManagedAgentsURLImageSource object`

              Image referenced by URL.

              - `type: "url"`

              - `url: string`

                URL of the image to fetch.

                minLength: 1

            - `BetaManagedAgentsFileImageSource object`

              Image referenced by file ID.

              - `type: "file"`

              - `file_id: string`

                ID of a previously uploaded file.

                minLength: 1

        - `BetaManagedAgentsDocumentBlock object`

          Document content specified directly as base64 data or plain text, or referenced by URL or file ID.

          - `type: "document"`

          - `source: BetaManagedAgentsBase64DocumentSource or BetaManagedAgentsPlainTextDocumentSource or BetaManagedAgentsURLDocumentSource or BetaManagedAgentsFileDocumentSource`

            The source of the document data.

            - `BetaManagedAgentsBase64DocumentSource object`

              Base64-encoded document data.

              - `type: "base64"`

              - `data: string`

                Base64-encoded document data.

                minLength: 1

              - `media_type: string`

                MIME type of the document (e.g., "application/pdf").

                minLength: 1

            - `BetaManagedAgentsPlainTextDocumentSource object`

              Plain text document content.

              - `type: "text"`

              - `data: string`

                The plain text content.

                minLength: 1

              - `media_type: "text/plain"`

                MIME type of the text content. Must be "text/plain".

            - `BetaManagedAgentsURLDocumentSource object`

              Document referenced by URL.

              - `type: "url"`

              - `url: string`

                URL of the document to fetch.

                minLength: 1

            - `BetaManagedAgentsFileDocumentSource object`

              Document referenced by file ID.

              - `type: "file"`

              - `file_id: string`

                ID of a previously uploaded file.

                minLength: 1

          - `context: optional string or null`

            Additional context about the document for the model.

          - `title: optional string or null`

            The title of the document.

        - `BetaManagedAgentsRedactedBlock object`

          Placeholder for content withheld by Anthropic model policy.

          - `type: "redacted"`

    - `BetaManagedAgentsDeploymentUserDefineOutcomeEvent object`

      An outcome the agent should work toward. The agent begins work on receipt.

      - `type: "user.define_outcome"`

      - `description: string`

        What the agent should produce. This is the task specification.

      - `rubric: BetaManagedAgentsFileRubric or BetaManagedAgentsTextRubric`

        How to grade the outcome. Text or file reference.

        - `BetaManagedAgentsFileRubric object`

          Rubric referenced by a file uploaded via the Files API.

          - `type: "file"`

          - `file_id: string`

            ID of the rubric file.

        - `BetaManagedAgentsTextRubric object`

          Rubric content provided inline as text.

          - `type: "text"`

          - `content: string`

            Rubric content, in plain text or Markdown. The grader treats it as freeform text.

      - `max_iterations: optional number or null`

        Maximum number of evaluate-and-revise cycles before giving up. Default 3, maximum 20.

        format: int32

    - `BetaManagedAgentsDeploymentSystemMessageEvent object`

      Privileged context for the accompanying turn and all subsequent turns, appended to the session's system context as a `role: "system"` turn rather than replacing the top-level system prompt.

      - `type: "system.message"`

      - `content: array of BetaManagedAgentsSystemContentBlock`

        System content blocks to append. Text-only.

        - `type: "text"`

        - `text: string`

          The text content.

          minLength: 1

  - `metadata: map[string]`

    Arbitrary key-value metadata. Maximum 16 pairs.

  - `name: string`

    Human-readable name.

  - `paused_reason: BetaManagedAgentsDeploymentPausedReason or null`

    Why the deployment is paused. Non-null when `status` is `paused`; null otherwise.

    - `BetaManagedAgentsManualDeploymentPausedReason object`

      The caller invoked the pause endpoint on the deployment.

      - `type: "manual"`

    - `BetaManagedAgentsErrorDeploymentPausedReason object`

      A scheduled run failed with an error that automatically pauses the deployment.

      - `type: "error"`

      - `error: BetaManagedAgentsDeploymentPausedReasonErrorObject`

        The failed run's error.

        - `BetaManagedAgentsEnvironmentArchivedDeploymentPausedReasonErrorObject object`

          The deployment's environment was archived.

          - `type: "environment_archived_error"`

        - `BetaManagedAgentsAgentArchivedDeploymentPausedReasonErrorObject object`

          The deployment's agent was archived.

          - `type: "agent_archived_error"`

        - `BetaManagedAgentsEnvironmentNotFoundDeploymentPausedReasonErrorObject object`

          The deployment's environment no longer exists.

          - `type: "environment_not_found_error"`

        - `BetaManagedAgentsVaultNotFoundDeploymentPausedReasonErrorObject object`

          A vault referenced by the deployment no longer exists.

          - `type: "vault_not_found_error"`

        - `BetaManagedAgentsFileNotFoundDeploymentPausedReasonErrorObject object`

          A file resource referenced by the deployment no longer exists.

          - `type: "file_not_found_error"`

        - `BetaManagedAgentsSessionResourceNotFoundDeploymentPausedReasonErrorObject object`

          A referenced resource no longer exists and its kind was not reported.

          - `type: "session_resource_not_found_error"`

        - `BetaManagedAgentsWorkspaceArchivedDeploymentPausedReasonErrorObject object`

          The deployment's workspace was archived.

          - `type: "workspace_archived_error"`

        - `BetaManagedAgentsOrganizationDisabledDeploymentPausedReasonErrorObject object`

          The deployment's organization is disabled.

          - `type: "organization_disabled_error"`

        - `BetaManagedAgentsMemoryStoreArchivedDeploymentPausedReasonErrorObject object`

          A memory store referenced by the deployment is archived.

          - `type: "memory_store_archived_error"`

        - `BetaManagedAgentsSkillNotFoundDeploymentPausedReasonErrorObject object`

          A skill referenced by the deployment's agent no longer exists.

          - `type: "skill_not_found_error"`

        - `BetaManagedAgentsVaultArchivedDeploymentPausedReasonErrorObject object`

          A vault referenced by the deployment is archived.

          - `type: "vault_archived_error"`

        - `BetaManagedAgentsUnknownDeploymentPausedReasonErrorObject object`

          An unrecognized error auto-paused the deployment. A fallback variant; matches a run whose `error.type` is `unknown_error`.

          - `type: "unknown_error"`

        - `BetaManagedAgentsSelfHostedResourcesUnsupportedDeploymentPausedReasonErrorObject object`

          The deployment configures resources, but its environment is self-hosted and cannot mount them.

          - `type: "self_hosted_resources_unsupported_error"`

        - `BetaManagedAgentsMCPEgressBlockedDeploymentPausedReasonErrorObject object`

          An MCP server host used by the deployment's agent is blocked by the environment's network policy.

          - `type: "mcp_egress_blocked_error"`

  - `resources: array of BetaManagedAgentsSessionResourceConfig`

    Resources attached to sessions created from this deployment. Echoes the input minus write-only credentials.

    - `BetaManagedAgentsGitHubRepositoryResourceConfig object`

      A GitHub repository mounted into each session's container. The authorization token is write-only and never returned.

      - `type: "github_repository"`

      - `url: string`

        GitHub URL of the repository.

      - `checkout: optional BetaManagedAgentsBranchCheckout or BetaManagedAgentsCommitCheckout or null`

        Branch or commit to check out. Defaults to the repository's default branch.

        - `BetaManagedAgentsBranchCheckout object`

          - `type: "branch"`

          - `name: string`

            Branch name to check out.

            minLength: 1, maxLength: 255

        - `BetaManagedAgentsCommitCheckout object`

          - `type: "commit"`

          - `sha: string`

            Full commit SHA to check out.

            minLength: 7, maxLength: 64, pattern: ^[0-9a-fA-F]+$

      - `mount_path: optional string or null`

        Mount path in the container. Defaults to `/workspace/<repo-name>`.

    - `BetaManagedAgentsFileResourceConfig object`

      A file mounted into each session's container.

      - `type: "file"`

      - `file_id: string`

        ID of a previously uploaded file.

      - `mount_path: optional string or null`

        Mount path in the container. Defaults to `/mnt/session/uploads/<file_id>`.

    - `BetaManagedAgentsMemoryStoreResourceConfig object`

      A memory store attached to each session created from this deployment.

      - `type: "memory_store"`

      - `memory_store_id: string`

        The memory store ID (`memstore_...`). Must belong to the caller's organization and workspace.

      - `access: optional "read_write" or "read_only" or null`

        Access mode for the mounted store. Defaults to `read_write`. `read_only` mounts the store as a read-only filesystem.

        - `"read_write"`

        - `"read_only"`

      - `instructions: optional string or null`

        Per-attachment guidance for the agent on how to use this store. Rendered into the memory section of the system prompt. Maximum 4096 characters.

  - `schedule: BetaManagedAgentsSchedule or null`

    Recurring cron schedule. Presence enables scheduled execution; null means manual-only. Includes computed timestamps (next fire times, last run) on the cron variant.

    - `type: "cron"`

    - `expression: string`

      Five-field POSIX cron expression: minute, hour, day-of-month, month, day-of-week (e.g., `0 9 * * 1-5` for weekdays at 9am). Day-of-week is 0-7, where 0 and 7 both mean Sunday. Extended cron syntax (seconds or year fields, and the special characters `L`, `W`, `#`, and `?`) is not supported, nor are predefined shortcuts such as `@daily`.

      minLength: 1, maxLength: 256

    - `timezone: string`

      IANA timezone identifier (e.g., "America/Los_Angeles", "UTC").

      minLength: 1

    - `last_run_at: optional string or null`

      Time the most recent scheduled run actually started. Null until one completes; preserved after the deployment is archived. Manual runs do not update this.

      format: date-time

    - `upcoming_runs_at: optional array of string`

      Up to 5 timestamps of upcoming cron occurrences. Non-empty for active and paused deployments (for a paused deployment, it shows what the schedule would do if unpaused); empty once the deployment is archived (`archived_at` set). Each run is delayed by a small per-schedule jitter, so it starts at or shortly after its listed time.

  - `status: BetaManagedAgentsDeploymentStatus`

    Computed status of the deployment: `active` or `paused`. Archived deployments report `active` with `archived_at` set.

    - `"active"`

      The deployment is active and can run sessions. Archived deployments also report this status; check `archived_at` to distinguish them.

    - `"paused"`

      The deployment is paused. Autonomous triggers are suppressed; manual runs are still permitted.

  - `updated_at: string`

    Time the deployment was last updated.

    format: date-time

  - `vault_ids: array of string`

    Vault IDs supplying stored credentials for sessions created from this deployment.

  - `budget: optional BetaManagedAgentsBudgetLimit or null`

    Spend ceiling applied to each session created from this deployment. Absent when no budget is set.

    - `type: "limit"`

    - `max_list_cost: BetaMonetaryAmount`

      Maximum list cost the session may accrue. List price is used regardless of any negotiated discount, so the cap triggers at or before the point where the actual charge reaches this amount.

      - `amount: string`

        Amount in minor units of the currency, as an integer decimal string with no leading zeros: `"2500"` is $25.00 and `"50"` is fifty cents. It is a string rather than a number so that no floating-point rounding is ever applied.

        maxLength: 19, pattern: ^(0|[1-9]\d*)$

      - `currency: BetaCurrency`

        Uppercase ISO 4217 currency code. Only `USD` is currently supported; the accepted set is closed and grows only when a new currency is priced.

- `next_page: optional string or null`

  Opaque cursor for the next page. Null when there are no more results.
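
A minimal pagination sketch follows, assuming the `next_page` value is sent back unchanged as the `page` query parameter and that a null or absent value ends the listing. The helper names `fetch_page` and `list_all_pages` are hypothetical. The `sed` extraction is a simplification that assumes no other `next_page` key (for example, inside `metadata`) appears in the response.

```bash
# Hypothetical helper: fetches one page. $1 is the cursor ("" for the first page).
fetch_page() {
  # Replace the positional parameters with the optional page argument.
  if [ -n "$1" ]; then
    set -- --data-urlencode "page=$1"
  else
    set --
  fi
  # -G sends the encoded data as query parameters on a GET request.
  curl -sS --fail -G https://api.anthropic.com/v1/deployments \
    --data-urlencode "limit=100" "$@" \
    -H 'anthropic-version: 2026-10-21' \
    -H 'anthropic-beta: managed-agents-2026-04-01' \
    -H "Authorization: Bearer $ANTHROPIC_API_KEY"
}

# Hypothetical helper: prints every page body until no cursor is returned.
list_all_pages() {
  cursor=""
  while :; do
    body=$(fetch_page "$cursor") || return 1
    printf '%s\n' "$body"
    # Assumption: the only string-valued "next_page" key is the top-level one.
    # A null or absent value does not match, which leaves the cursor empty.
    cursor=$(printf '%s\n' "$body" |
      sed -n 's/.*"next_page": *"\([^"]*\)".*/\1/p' | tail -n 1)
    [ -n "$cursor" ] || return 0
  done
}
```

The cursor is URL-encoded rather than concatenated into the URL because it is opaque and may contain reserved characters such as `=`. Where `jq` is available, `jq -r '.next_page // empty'` is a more robust replacement for the `sed` step.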

## Example

```bash
curl https://api.anthropic.com/v1/deployments \
    -H 'anthropic-version: 2026-10-21' \
    -H 'anthropic-beta: managed-agents-2026-04-01' \
    -H "Authorization: Bearer $ANTHROPIC_API_KEY"
```
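
The same request can be narrowed with query parameters. This sketch filters by agent and by an inclusive creation window; the helper name `list_deployments_between` is hypothetical, and it assumes the server accepts percent-encoded brackets in parameter names and RFC 3339 timestamps for the `date-time` format.

```bash
# Hypothetical helper.
# Usage: list_deployments_between AGENT_ID SINCE UNTIL
list_deployments_between() {
  # --data-urlencode encodes only the value, so the brackets in
  # created_at[gte] and created_at[lte] are written as %5B and %5D.
  # Assumption: the server decodes them back to "[" and "]".
  curl -sS --fail -G https://api.anthropic.com/v1/deployments \
    --data-urlencode "agent_id=$1" \
    --data-urlencode "created_at%5Bgte%5D=$2" \
    --data-urlencode "created_at%5Blte%5D=$3" \
    -H 'anthropic-version: 2026-10-21' \
    -H 'anthropic-beta: managed-agents-2026-04-01' \
    -H "Authorization: Bearer $ANTHROPIC_API_KEY"
}
```

A call might look like `list_deployments_between agent_011CZkYpogX7uDKUyvBTophP 2026-03-01T00:00:00Z 2026-03-31T23:59:59Z`. Encoding the values matters for timestamps with an offset such as `+02:00`, because an unencoded `+` is commonly decoded as a space.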

### Response (200)

```json
{
  "data": [
    {
      "id": "depl_011CZkZcDH3vPqd7xnEfwTai",
      "agent": {
        "id": "agent_011CZkYpogX7uDKUyvBTophP",
        "type": "agent",
        "version": 1
      },
      "archived_at": null,
      "async_tools": {
        "type": "disabled"
      },
      "created_at": "2026-03-15T10:00:00Z",
      "description": "Compiles yesterday's orders into a report every weekday morning.",
      "environment_id": "env_011CZkZ9X2dpNyB7HsEFoRfW",
      "initial_events": [
        {
          "content": [
            {
              "text": "Compile yesterday's orders into report.md.",
              "type": "text"
            }
          ],
          "type": "user.message"
        }
      ],
      "metadata": {},
      "name": "Daily order report",
      "paused_reason": null,
      "resources": [],
      "schedule": {
        "expression": "0 9 * * 1-5",
        "timezone": "America/Los_Angeles",
        "type": "cron",
        "last_run_at": "2026-03-16T16:00:09Z",
        "upcoming_runs_at": [
          "2026-03-17T16:00:00Z",
          "2026-03-18T16:00:00Z"
        ]
      },
      "status": "active",
      "type": "deployment",
      "updated_at": "2026-03-15T10:00:00Z",
      "vault_ids": [
        "vlt_011CZkZDLs7fYzm1hXNPeRjv"
      ],
      "budget": {
        "max_list_cost": {
          "amount": "2500",
          "currency": "USD"
        },
        "type": "limit"
      }
    }
  ],
  "next_page": "page_MjAyNS0wNS0xNFQwMDowMDowMFo="
}
```
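
Two fields in this response need care when displayed: `status` reads `active` for archived deployments, and `amount` is a string of minor units. The sketch below shows one way to handle both, assuming the values have already been extracted from the JSON and that the currency is `USD` (two minor-unit digits). The helper names and the derived `archived` label are hypothetical; the API itself does not return an `archived` status.

```bash
# Hypothetical helper. Usage: deployment_state STATUS ARCHIVED_AT
# "archived" is a client-side label, not a status value returned by the API.
deployment_state() {
  case ${2-} in
    "" | null) printf '%s\n' "$1" ;;   # not archived: report status as-is
    *) printf '%s\n' "archived" ;;     # archived_at set: overrides status
  esac
}

# Hypothetical helper. Usage: format_usd AMOUNT
# Assumption: two minor-unit digits, as for USD.
format_usd() {
  minor=${1-}
  # Mirror the documented pattern: digits only, no leading zeros.
  case $minor in
    "" | *[!0-9]* | 0?*) echo "invalid amount" >&2; return 1 ;;
  esac
  # Left-pad to three digits so there is always a whole-dollar part.
  while [ "${#minor}" -lt 3 ]; do
    minor="0$minor"
  done
  # Split as text: everything but the last two digits, then the last two.
  dollars=${minor%??}
  cents=${minor#"$dollars"}
  printf '$%s.%s\n' "$dollars" "$cents"
}
```

With the sample values, `deployment_state active null` prints `active` and `format_usd 2500` prints `$25.00`. Splitting the amount as text avoids both floating-point rounding and integer overflow on values up to the 19-character maximum.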

## Example (Claude Platform on AWS)

```bash
curl https://aws-external-anthropic.$AWS_REGION.api.aws/v1/deployments \
    -H 'anthropic-version: 2026-10-21' \
    -H 'anthropic-beta: managed-agents-2026-04-01' \
    --aws-sigv4 "aws:amz:$AWS_REGION:aws-external-anthropic" \
    --user "$AWS_ACCESS_KEY_ID:$AWS_SECRET_ACCESS_KEY" \
    -H "x-amz-security-token: $AWS_SESSION_TOKEN" \
    -H "anthropic-workspace-id: $ANTHROPIC_AWS_WORKSPACE_ID"
```

## Example (Google Cloud, Anthropic managed)

```bash
curl https://claude.googleapis.com/v1/projects/$ANTHROPIC_GOOGLE_CLOUD_PROJECT/locations/global/workspaces/$ANTHROPIC_GOOGLE_CLOUD_WORKSPACE_ID/invoke/v1/deployments \
    -H 'anthropic-version: 2026-10-21' \
    -H 'anthropic-beta: managed-agents-2026-04-01' \
    -H "Authorization: Bearer $(gcloud auth application-default print-access-token)"
```