---
title: List Dreams
url: https://platform.claude.com/docs/en/api/beta/dreams/list
---

# List Dreams

**GET** `/v1/dreams`

List the dreams in the workspace, newest first.

Archived dreams are left out unless `include_archived` is `true`.

See the [Dreams guide](https://platform.claude.com/docs/en/managed-agents/dreams?sdk=http#list-dreams) for how to page through dreams.

## Query parameters

- `"created_at[gt]": optional string`

  Return only dreams created strictly after this time, given as an RFC 3339 timestamp.

  format: date-time

- `"created_at[lt]": optional string`

  Return only dreams created strictly before this time, given as an RFC 3339 timestamp.

  format: date-time

- `include_archived: optional boolean`

  Whether to include archived dreams. Defaults to `false`.

- `limit: optional number`

  The maximum number of dreams to return, from 1 to 100. Defaults to 20.

  format: int32, maximum: 100

- `page: optional string`

  The cursor for the page to return, taken from `next_page` in a previous response.

  Leave it out to get the first page.

- `"statuses[]": optional array of BetaDreamStatus`

  Return only dreams that have one of these statuses.

  Repeat the parameter to give more than one status. Leave it out to return dreams of every status.

  - `"pending"`

    The dream is waiting to start and hasn't read its inputs yet.

    `outputs` is empty and every `usage` count is zero.

  - `"running"`

    The dream is reading its inputs and writing its result.

    `usage` updates while the dream has this status.

  - `"completed"`

    The dream finished and its output memory store holds the complete result.

  - `"failed"`

    The dream stopped with an error, which `error` describes.

    If `outputs` references a memory store, that memory store keeps what the dream wrote before it stopped.

  - `"canceled"`

    A cancel request stopped the dream before it reached `completed` or `failed`.

    If `outputs` references a memory store, that memory store keeps what the dream wrote. `usage` can keep changing after the cancel.
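
The bracketed parameter names need some care on the command line, because curl treats `[` and `]` in a URL as globbing syntax unless you pass `--globoff`. Below is a minimal sketch that builds a filtered query string and repeats `statuses[]` once per status. The helper name `dreams_query` and the sample values are hypothetical, and the sketch assumes the server decodes percent-encoded brackets as usual.

```bash
# Hypothetical helper: print a query string for GET /v1/dreams.
# Usage: dreams_query CREATED_AFTER LIMIT [STATUS...]
dreams_query() {
  local after limit query s
  # Percent-encode ":" and "+", which can appear in an RFC 3339 timestamp.
  after=$(printf '%s' "$1" | sed -e 's/:/%3A/g' -e 's/+/%2B/g')
  limit="$2"
  shift 2
  # Assumption: %5B and %5D are decoded to "[" and "]" by the server.
  query="created_at%5Bgt%5D=${after}&limit=${limit}"
  # Repeat statuses[] once for each remaining argument.
  for s in "$@"; do
    query="${query}&statuses%5B%5D=${s}"
  done
  printf '%s\n' "$query"
}

dreams_query 2026-04-21T00:00:00Z 50 failed canceled
```

Append the output to `https://api.anthropic.com/v1/dreams?` and quote the full URL so the shell doesn't interpret the `&` characters. Passing no statuses leaves `statuses[]` out, which returns dreams of every status.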

## Headers

- `"anthropic-version": optional string`

  The version of the Claude API you want to use.

  See [API versioning](https://platform.claude.com/docs/en/api/versioning?sdk=http) for the versioning policy and version history.

- `"anthropic-beta": optional array of AnthropicBeta`

  This endpoint is in beta: although the header is typed as optional, requests to this endpoint must send `dreaming-2026-04-21` in it.

  - `string`

  - `"computer-use-2024-10-22"`

  - `"computer-use-2025-01-24"`

  - `"output-128k-2025-02-19"`

  - `"mcp-client-2025-04-04"`

  - `"mcp-client-2025-11-20"`

  - `"dev-full-thinking-2025-05-14"`

  - `"interleaved-thinking-2025-05-14"`

  - `"code-execution-2025-05-22"`

  - `"context-1m-2025-08-07"`

  - `"context-management-2025-06-27"`

  - `"model-context-window-exceeded-2025-08-26"`

  - `"fast-mode-2026-02-01"`

  - `"output-300k-2026-03-24"`

  - `"user-profiles-2026-03-24"`

  - `"user-profiles-2026-08-18"`

  - `"user-profiles-2026-09-04"`

  - `"advisor-tool-2026-03-01"`

  - `"managed-agents-2026-04-01"`

  - `"dreaming-2026-04-21"`

  - `"thinking-token-count-2026-05-13"`

  - `"server-side-fallback-2026-06-01"`

  - `"server-side-fallback-2026-07-01"`

  - `"fallback-credit-2026-06-01"`

  - `"fallback-credit-2026-07-01"`

  - `"agent-memory-2026-07-22"`

  - `"mid-conversation-tool-changes-2026-07-01"`

  - `"compact-2026-01-12"`

  - `"computer-use-2025-11-24"`

  - `"mcp-tunnels-2026-06-22"`

  - `"structured-outputs-2025-11-13"`

  - `"task-budgets-2026-03-13"`

  - `"thinking-display-updates-2026-08-18"`

  - `"mid-conversation-output-config-2026-07-01"`

  - `"thinking-binding-controls-2026-08-01"`

  - `"mid-conversation-system-clear-at-2026-08-21"`

  - `"compact-2026-09-04"`

  - `"inline-tools-2026-09-15"`

  - `"mcp-client-2026-09-15"`

  - `"ce-plugins-2026-09-01"`

  - `"spend-limit-reads-2026-09-26"`

  - `"telemetry-destinations-2026-08-11"`

  - `"webhooks-2026-10-07"`

  - `"admin-user-sign-out-2026-10-08"`

  - `"message-threads-2026-08-12"`

  - `"analytics-usage-cost-2026-08-24"`

  - `"experimental-claude-tag-2026-10-21"`

  - `"admin-ip-allowlist-2026-10-22"`

  - `"ce-claude-code-managed-settings-2026-10-06"`

  - `"ce-connectors-2026-09-16"`

  - `"ce-project-tags-2026-10-09"`

  - `"efs-2026-10-01"`

  - `"google-managed-data-controls-2026-09-01"`

  - `"mcp-client-2026-11-21"`

  - `"platform-efs-attestation-2026-11-05"`

  - `"resumption-2026-10-08"`

  - `"thinking-display-titles-2026-12-01"`

  - `"user-profiles-billing-2026-10-01"`

- `"anthropic-workspace-id": optional string`

  The ID of the workspace to use for this request (for example, `wrkspc_011CZkZaBF1tNoB5wlCeusgy`).

  Needed only for credentials that can act on more than one workspace. A credential that belongs to a specific workspace can leave it out; if the header is sent, it must match that workspace.
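
One way to apply these header rules is to always send the version and beta headers and add the workspace header only when a workspace ID is configured. This is a minimal sketch: the function name `list_dreams` and the variable `ANTHROPIC_WORKSPACE_ID` are hypothetical, while the URL, header values, and `ANTHROPIC_API_KEY` come from this page.

```bash
# Hypothetical helper: request the first page of dreams.
list_dreams() {
  # Collect the headers in the function's positional parameters.
  set -- \
    -H 'anthropic-version: 2026-10-21' \
    -H 'anthropic-beta: dreaming-2026-04-21' \
    -H "Authorization: Bearer $ANTHROPIC_API_KEY"
  # ANTHROPIC_WORKSPACE_ID is a hypothetical variable name.
  # Send the workspace header only when it is set and non-empty.
  if [ -n "${ANTHROPIC_WORKSPACE_ID:-}" ]; then
    set -- "$@" -H "anthropic-workspace-id: $ANTHROPIC_WORKSPACE_ID"
  fi
  curl -sS https://api.anthropic.com/v1/dreams "$@"
}
```

With this shape, the same function should work for a workspace-scoped credential (leave the variable unset) and for a credential that can act on several workspaces (set it).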

## Returns

- `data: array of BetaDream`

  The dreams on this page, newest first.

  - `type: "dream"`

  - `id: string`

    The unique ID of the dream (`drm_...`).

  - `archived_at: string or null`

    When the dream was archived, as an RFC 3339 timestamp, or `null` if it hasn't been archived.

    format: date-time

  - `created_at: string`

    When the dream was created, as an RFC 3339 timestamp.

    Lists of dreams are sorted by this time, newest first.

    format: date-time

  - `ended_at: string or null`

    When the dream reached `completed`, `failed`, or `canceled`, as an RFC 3339 timestamp, or `null` if it is still `pending` or `running`.

    format: date-time

  - `error: BetaDreamErrorObject or null`

    Why the dream failed, or `null` if `status` isn't `failed`.

    - `type: string`

      A code for why the dream failed, such as `timeout` or `internal_error`.

      The [Dreams guide](https://platform.claude.com/docs/en/managed-agents/dreams?sdk=http#errors) lists common error codes and when they occur.

    - `message: string`

      A human-readable explanation of why the dream failed.

  - `inputs: array of BetaDreamInput`

    The sources that the dream reads, as given in the request that created it.

    - `BetaDreamMemoryStoreInput object`

      The memory store that a dream reads, given as an entry in `inputs`.

      With `output_behavior` set to `update_existing`, the dream writes its result into this memory store. Otherwise the dream doesn't change it.

      - `type: "memory_store"`

      - `memory_store_id: string`

        The ID of the memory store for the dream to read (`memstore_...`).

        The memory store must be in the same workspace as the dream and must not be archived.

        minLength: 1

    - `BetaDreamSessionsInput object`

      The sessions that a dream reads, given as an entry in `inputs`.

      - `type: "sessions"`

      - `session_ids: array of string`

        The IDs of the sessions whose transcripts the dream reads (`sesn_...`).

        The request that creates the dream must give 1 to 100 IDs, with no duplicates. Each session must be in the same workspace as the dream. Responses list the IDs in sorted order.

  - `instructions: string or null`

    The guidance given when the dream was created, or `null` if none was given.

  - `model: BetaDreamModelConfig`

    The model that runs the dream, as set in the request that created it.

    The dream uses this model for all of its work. The response always gives the model as an object, even if the request gave only a model ID.

    - `id: string`

      The ID of the model that runs the dream, as given in the request that created it.

      minLength: 1, maxLength: 256

    - `speed: optional "standard" or "fast"`

      How fast the model generates output for the dream. The type lists both values, but for a dream this is always `standard`.

      - `"standard"`

      - `"fast"`

  - `output_behavior: BetaOutputBehavior`

    Where the dream writes its result, as set in the request that created it. If that request left out `output_behavior`, the dream uses `create_new`.

    - `BetaOutputBehaviorCreateNew object`

      Write the result to a new memory store that starts as a copy of the input memory store. This is the default.

      The new memory store is in the same workspace as the dream. The dream doesn't change the input memory store.

      - `type: "create_new"`

    - `BetaOutputBehaviorUpdateExisting object`

      Write the result into the input memory store instead of a new memory store.

      The credential must be allowed to write memory stores, or the request that creates the dream returns a 403 error. If another `update_existing` dream on the same memory store hasn't fully stopped, that request returns a 409 error.

      - `type: "update_existing"`

      - `memory_store_id: string`

        The ID of the memory store for the dream to write its result to (`memstore_...`). It must be the memory store in the `memory_store` entry of `inputs`.

        minLength: 1

  - `outputs: array of BetaDreamOutput`

    A one-item array with the memory store that holds the dream's result, or an empty array until the dream records that memory store.

    The array is empty while the dream is `pending` and for a short time after it starts `running`. It can stay empty if the dream fails or is canceled before then. The memory store holds the complete result only once `status` is `completed`.

    See the [Dreams guide](https://platform.claude.com/docs/en/managed-agents/dreams?sdk=http#use-the-output) for how to review and use the result.

    - `type: "memory_store"`

    - `memory_store_id: string`

      The ID of the memory store that the dream writes its result to (`memstore_...`).

      With `output_behavior` set to `create_new`, this is a new memory store. With `update_existing`, it is the input memory store.

  - `session_id: string or null`

    The ID of the session that runs the dream (`sesn_...`), or `null` if that session hasn't started.

    Stream that session's events to follow what the dream reads and writes.

    See the [Dreams guide](https://platform.claude.com/docs/en/managed-agents/dreams?sdk=http#watch-the-pipeline-run) for how to watch a running dream.

  - `status: BetaDreamStatus`

    Where the dream is in its lifecycle.

    `completed`, `failed`, and `canceled` are final: once a dream has one of these statuses, its status doesn't change again.

    See the [Dreams guide](https://platform.claude.com/docs/en/managed-agents/dreams?sdk=http#lifecycle) for what each status means.

    - `"pending"`

      The dream is waiting to start and hasn't read its inputs yet.

      `outputs` is empty and every `usage` count is zero.

    - `"running"`

      The dream is reading its inputs and writing its result.

      `usage` updates while the dream has this status.

    - `"completed"`

      The dream finished and its output memory store holds the complete result.

    - `"failed"`

      The dream stopped with an error, which `error` describes.

      If `outputs` references a memory store, that memory store keeps what the dream wrote before it stopped.

    - `"canceled"`

      A cancel request stopped the dream before it reached `completed` or `failed`.

      If `outputs` references a memory store, that memory store keeps what the dream wrote. `usage` can keep changing after the cancel.

  - `usage: BetaDreamUsage`

    The dream's token counts, which stop changing once its `status` is `completed` or `failed`. After a cancel, they can keep changing.

    - `cache_creation_input_tokens: number`

      The dream's input tokens that were written to the prompt cache, for both the 5-minute and 1-hour cache durations.

      format: int32

    - `cache_read_input_tokens: number`

      The dream's input tokens that were read from the prompt cache.

      format: int32

    - `input_tokens: number`

      The dream's input tokens that weren't read from or written to the prompt cache.

      format: int32

    - `output_tokens: number`

      The tokens that the model generated for the dream.

      format: int32

- `next_page: string or null`

  The cursor for the next page, or `null` if this is the last page.

  Pass it as `page` to get the next page.
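
Paging follows from these two fields: leave `page` out on the first request, then pass each `next_page` value back until it is `null`. The sketch below shows that loop. The function names `next_cursor` and `list_all_dreams` are hypothetical, and the `sed` extraction assumes the cursor string contains no escaped quotes.

```bash
# Hypothetical helper: read a response body on stdin and print next_page.
# Prints nothing when next_page is null.
# Assumption: the cursor contains no escaped double quotes.
next_cursor() {
  tr -d '\n' | sed -n 's/.*"next_page"[[:space:]]*:[[:space:]]*"\([^"]*\)".*/\1/p'
}

# Hypothetical helper: print the response body of every page in order.
list_all_dreams() {
  local page="" body
  while :; do
    # -G sends the --data-urlencode values as query parameters.
    set -- -G --data-urlencode 'limit=100'
    if [ -n "$page" ]; then
      set -- "$@" --data-urlencode "page=$page"
    fi
    # -f makes curl fail on HTTP errors, which stops the loop.
    body=$(curl -fsS https://api.anthropic.com/v1/dreams "$@" \
      -H 'anthropic-version: 2026-10-21' \
      -H 'anthropic-beta: dreaming-2026-04-21' \
      -H "Authorization: Bearer $ANTHROPIC_API_KEY") || return 1
    printf '%s\n' "$body"
    page=$(printf '%s' "$body" | next_cursor)
    # An empty cursor means this was the last page.
    [ -n "$page" ] || break
  done
}
```

Using the maximum `limit` of 100 keeps the number of requests low. If `jq` is available, `jq -r '.next_page // empty'` is a sturdier body for `next_cursor` than `sed`.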

## Example

```bash
curl https://api.anthropic.com/v1/dreams \
    -H 'anthropic-version: 2026-10-21' \
    -H 'anthropic-beta: dreaming-2026-04-21' \
    -H "Authorization: Bearer $ANTHROPIC_API_KEY"
```

### Response (200)

```json
{
  "data": [
    {
      "id": "id",
      "archived_at": "2019-12-27T18:11:19.117Z",
      "created_at": "2019-12-27T18:11:19.117Z",
      "ended_at": "2019-12-27T18:11:19.117Z",
      "error": {
        "message": "message",
        "type": "type"
      },
      "inputs": [
        {
          "memory_store_id": "x",
          "type": "memory_store"
        }
      ],
      "instructions": "instructions",
      "model": {
        "id": "x",
        "speed": "standard"
      },
      "output_behavior": {
        "type": "create_new"
      },
      "outputs": [
        {
          "memory_store_id": "memory_store_id",
          "type": "memory_store"
        }
      ],
      "session_id": "session_id",
      "status": "pending",
      "type": "dream",
      "usage": {
        "cache_creation_input_tokens": 0,
        "cache_read_input_tokens": 0,
        "input_tokens": 0,
        "output_tokens": 0
      }
    }
  ],
  "next_page": "next_page"
}
```
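
When you read each entry in `data`, a final `status` and settled `usage` aren't the same thing: a `canceled` dream is final, but its token counts can keep changing. The sketch below encodes those rules and adds up the three input counts. All three function names and the sample counts are hypothetical, and treating the sum as total input is an inference from the field descriptions.

```bash
# Hypothetical helper: succeed if the status can't change again.
is_final() {
  case "$1" in
    completed|failed|canceled) return 0 ;;
    *) return 1 ;;
  esac
}

# Hypothetical helper: succeed if the usage counts have stopped changing.
# canceled is excluded because usage can keep changing after a cancel.
usage_is_settled() {
  case "$1" in
    completed|failed) return 0 ;;
    *) return 1 ;;
  esac
}

# Hypothetical helper: sum input_tokens, cache_creation_input_tokens,
# and cache_read_input_tokens.
# Assumption: the three counts don't overlap, as their descriptions suggest.
total_input_tokens() {
  echo $(( $1 + $2 + $3 ))
}

if is_final canceled && ! usage_is_settled canceled; then
  echo "canceled is final, but usage may still change"
fi
total_input_tokens 1200 300 4500  # made-up counts, prints 6000
```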

## Example (Claude Platform on AWS)

```bash
curl "https://aws-external-anthropic.$AWS_REGION.api.aws/v1/dreams" \
    -H 'anthropic-version: 2026-10-21' \
    -H 'anthropic-beta: dreaming-2026-04-21' \
    --aws-sigv4 "aws:amz:$AWS_REGION:aws-external-anthropic" \
    --user "$AWS_ACCESS_KEY_ID:$AWS_SECRET_ACCESS_KEY" \
    -H "x-amz-security-token: $AWS_SESSION_TOKEN" \
    -H "anthropic-workspace-id: $ANTHROPIC_AWS_WORKSPACE_ID"
```

## Example (Google Cloud, Anthropic managed)

```bash
curl "https://claude.googleapis.com/v1/projects/$ANTHROPIC_GOOGLE_CLOUD_PROJECT/locations/global/workspaces/$ANTHROPIC_GOOGLE_CLOUD_WORKSPACE_ID/invoke/v1/dreams" \
    -H 'anthropic-version: 2026-10-21' \
    -H 'anthropic-beta: dreaming-2026-04-21' \
    -H "Authorization: Bearer $(gcloud auth application-default print-access-token)"
```