---
title: List Effective Spend Limits
url: https://platform.claude.com/docs/en/api/beta/organization/spend_limits/effective/list
---

# List Effective Spend Limits

**GET** `/v1/organizations/spend_limits/effective`

List each member's effective spend limit and period-to-date spend.

Returns one row for each (member, period) pair that resolves to a spend limit,
along with the `source` scope the limit was inherited from. Results are
paginated by member, so a member's periods never split across pages.
Supported for Claude Enterprise organizations only, not for Claude Console
organizations.
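
Because a member's periods always arrive on the same page, a client can group rows by member one page at a time. A minimal sketch, assuming `jq` is installed and that `actor` identifies the member a row belongs to (`group_by_member` is a hypothetical helper name):

```bash
# group_by_member is a hypothetical helper; it reads one response page on stdin.
# Assumption: `actor` identifies the member the row belongs to.
group_by_member() {
  jq -r '
    .data
    | group_by(.actor.user_id // .actor.scoped_api_key_id)
    | .[]
    | (.[0].actor.user_id // .[0].actor.scoped_api_key_id) + ": "
      + (map(.period + "=" + .source.type) | join(", "))
  '
}
```

Piping a page into it prints one line per member, listing each period next to the type of scope its limit came from.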

## Query parameters

- `limit: optional number`

  Maximum number of members per page. A member's period rows never split across pages, so a page may carry more rows than this. Defaults to `20`.

  default: 20, minimum: 1, maximum: 1000

- `page: optional string`

  Opaque cursor from a previous response's `next_page` field.

- `"period[]": optional array of BetaSpendLimitPeriod`

  Restrict the report to these limit periods. Omit to return one row for every period in which each member has a resolved spend limit.

  maxItems: 3

  - `"daily"`

  - `"monthly"`

  - `"weekly"`

- `"user_ids[]": optional array of string`

  Restrict the report to these members, by tagged user ID (`user_...`). At most 100 entries.

  maxItems: 100
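
The parameters above can be combined into a cursor-pagination loop. A minimal sketch, assuming `curl` and `jq` are installed, that array parameters are sent by repeating the key, and that a `null` `next_page` marks the last page (`list_effective_limits` is a hypothetical helper name; the headers are copied from the Example section):

```bash
# list_effective_limits is a hypothetical helper.
# Arguments: zero or more periods, e.g. `list_effective_limits daily monthly`.
list_effective_limits() {
  # Assumption: array parameters repeat the key. %5B%5D is "[]" percent-encoded.
  query="limit=100"
  for period in "$@"; do
    query="$query&period%5B%5D=$period"
  done

  cursor=""
  while :; do
    # Rebuild the curl data arguments; add the cursor after the first page.
    set -- --data "$query"
    if [ -n "$cursor" ]; then
      set -- "$@" --data-urlencode "page=$cursor"
    fi

    # -G sends the data arguments as the query string of a GET request.
    body=$(curl -sS --fail -G \
      https://api.anthropic.com/v1/organizations/spend_limits/effective \
      -H 'anthropic-version: 2026-10-21' \
      -H "Authorization: Bearer $ANTHROPIC_API_KEY" \
      "$@") || return 1

    # Print one compact JSON row per line.
    printf '%s\n' "$body" | jq -c '.data[]'

    # Assumption: a null next_page means there are no more pages.
    cursor=$(printf '%s\n' "$body" | jq -r '.next_page // empty')
    [ -n "$cursor" ] || break
  done
}
```

The cursor is URL-encoded because it is opaque and its character set is not documented here. A `user_ids[]` filter could be appended to `query` the same way as `period[]`.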

## Headers

- `"anthropic-version": optional string`

  The version of the Claude API you want to use.

  Read more about [versioning and our version history](https://platform.claude.com/docs/en/api/versioning?sdk=http).

## Returns

- `data: array of BetaSpendSummary`

  - `actor: BetaSpendLimitUserActor or BetaSpendLimitScopedAPIKeyActor`

    - `BetaSpendLimitUserActor object`

      A user within the organization. `name` and `email_address` are
      null when the underlying account is unavailable or has been deleted;
      `deleted` is true only for deleted accounts.

      - `type: "user_actor"`

        Actor type. Always `user_actor`.

        default: user_actor

      - `deleted: boolean`

        True only when the underlying account has been deleted.

        default: false

      - `email_address: string or null`

        The user's email address. Null when the account is unavailable or has been deleted.

      - `name: string or null`

        The user's current display name. Null when the account is unavailable, has been deleted, or has no name set.

      - `user_id: string`

        Tagged ID of the user.

    - `BetaSpendLimitScopedAPIKeyActor object`

      A scoped Admin API key acting on behalf of the organization.

      - `type: "scoped_api_key_actor"`

        default: scoped_api_key_actor

      - `scoped_api_key_id: string`

  - `amount: string or null`

    Effective limit amount, as a non-negative integer decimal string in the minor unit of `currency` (cents for USD). `null` means no limit applies for this row's `period`. Each period resolves independently, so another period may still cap this member.

  - `auto_raise: BetaSpendLimitAutoRaise or null`

    The `auto_raise` of the limit that `spend_limit_id` identifies: `null` unless `source` is the member's own per-user limit (type `user`) and that limit has an automatic raise.

    - `expires_at: string`

      RFC 3339 datetime at which the raise expires: the start of the limit's next period. The limit keeps the raised amount until Anthropic reverts it some time later, so this can be in the past.

      format: date-time

    - `reverts_to: BetaSpendLimitAutoRaiseRevertsTo`

      What the revert does: restore the member's earlier per-user amount, or remove this limit so an inherited one applies again.

      - `BetaSpendLimitAutoRaiseRevertsToAmount object`

        The member had a per-user limit before the raise. The revert restores
        this amount.

        - `type: "amount"`

          Always `amount` for this variant.

          default: amount

        - `amount: string`

          The per-user limit the member had before the raise, as a non-negative integer decimal string in the minor unit of the limit's `currency`.

      - `BetaSpendLimitAutoRaiseRevertsToInherited object`

        The member had no per-user limit for this period before the raise. The
        revert removes this limit, and any inherited limit applies again.

        - `type: "inherited"`

          Always `inherited` for this variant.

          default: inherited

    - `spend_limit_increase_request_id: string`

      Tagged ID (`slir_...`) of the spend-limit increase request whose automatic approval set this limit.

  - `currency: string`

    ISO 4217 code of the organization's billing currency. `amount` and `period_to_date_spend` are expressed in this currency's minor unit.

  - `period: BetaSpendLimitPeriod`

    Period this row's effective limit and spend are reported for.

    - `"daily"`

    - `"monthly"`

    - `"weekly"`

  - `period_to_date_spend: string`

    The member's spend so far in the current period, as a non-negative decimal string in the minor unit of `currency` (cents for USD). May carry fractional minor units up to three decimal places (e.g. `"12050.5"`), because metered usage is not rounded to whole cents. Reads as `"0"` when the spend reading is temporarily unavailable.

  - `scope: BetaSpendLimitUserScope or BetaSpendLimitSeatTierScope or BetaSpendLimitRBACGroupScope or 4 more`

    - `BetaSpendLimitUserScope object`

      Scope selecting a single member of the organization.

      - `type: "user"`

        Scope type. Always `user` for this scope.

        default: user

      - `user_id: string`

        Tagged ID of the member the spend limit applies to.

    - `BetaSpendLimitSeatTierScope object`

      - `type: "seat_tier"`

        default: seat_tier

      - `seat_tier: string`

    - `BetaSpendLimitRBACGroupScope object`

      - `type: "rbac_group"`

        default: rbac_group

      - `rbac_group_id: string`

    - `BetaSpendLimitOrganizationServiceScope object`

      - `type: "organization_service"`

        default: organization_service

      - `service: string`

    - `BetaSpendLimitOrganizationScope object`

      - `type: "organization"`

        default: organization

    - `BetaSpendLimitWorkspaceScope object`

      Scope selecting one workspace of a Claude Console organization.

      - `type: "workspace"`

        Scope type. Always `workspace` for this scope.

        default: workspace

      - `workspace_id: string`

        Tagged ID of the workspace the spend limit applies to.

    - `BetaSpendLimitUsageTierScope object`

      Scope of the monthly spend cap Anthropic sets for a Claude Console
      organization from its usage tier, or a higher cap Anthropic granted the
      organization. Read-only; its `created_at` and `updated_at` are the
      organization's creation time, so `amount` can change while `updated_at` stays
      the same.

      - `type: "usage_tier"`

        Scope type. Always `usage_tier` for this scope.

        default: usage_tier

  - `source: BetaSpendLimitUserScope or BetaSpendLimitSeatTierScope or BetaSpendLimitRBACGroupScope or 4 more`

    Scope the row's spend limit was inherited from.

    - `BetaSpendLimitUserScope object`

      Scope selecting a single member of the organization.

    - `BetaSpendLimitSeatTierScope object`

    - `BetaSpendLimitRBACGroupScope object`

    - `BetaSpendLimitOrganizationServiceScope object`

    - `BetaSpendLimitOrganizationScope object`

    - `BetaSpendLimitWorkspaceScope object`

      Scope selecting one workspace of a Claude Console organization.

    - `BetaSpendLimitUsageTierScope object`

      Scope of the monthly spend cap Anthropic sets for a Claude Console
      organization from its usage tier, or a higher cap Anthropic granted the
      organization. Read-only; its `created_at` and `updated_at` are the
      organization's creation time, so `amount` can change while `updated_at` stays
      the same.

  - `spend_limit_id: string`

    ID of the spend limit this row reports on.

- `next_page: string or null`

  Opaque cursor to pass as the `page` query parameter to fetch the next page.
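
`auto_raise.reverts_to` is a tagged union, so a client needs to branch on its `type`. A minimal sketch that lists rows with an automatic raise and what the revert will do, assuming `jq` is installed (`describe_raises` is a hypothetical helper name):

```bash
# describe_raises is a hypothetical helper; it reads one response page on stdin.
# A non-null auto_raise implies a `user` source, so source.user_id is read directly.
describe_raises() {
  jq -r '
    .data[]
    | select(.auto_raise != null)
    | .source.user_id + " " + .period
      + ": expires " + .auto_raise.expires_at + ", then "
      + (if .auto_raise.reverts_to.type == "amount"
         then "reverts to " + .auto_raise.reverts_to.amount
         else "falls back to any inherited limit"
         end)
  '
}
```

The filter checks whether `auto_raise` is present rather than comparing `expires_at` with the current time, since the raised amount stays in place until Anthropic reverts it.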

## Errors

Each code below is the value of `error.details.error_code` in the response body.

Like any method, this one can also return the general [HTTP errors](https://platform.claude.com/docs/en/api/errors?sdk=http).

- `organization_type_not_supported` (HTTP status 400)

  The endpoint does not support the organization's type. This endpoint supports Claude Enterprise organizations only.
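
A client can tell this error apart from the general HTTP errors by reading `error.details.error_code`. A minimal sketch, assuming `jq` is installed and the error body is JSON (`explain_error` and its messages are hypothetical):

```bash
# explain_error is a hypothetical helper.
# Argument: the HTTP status code. Stdin: the response body (assumed to be JSON).
explain_error() {
  status=$1
  # Empty when the body carries no error_code.
  code=$(jq -r '.error.details.error_code // empty')
  if [ "$status" = "400" ] && [ "$code" = "organization_type_not_supported" ]; then
    echo "organization type not supported by this endpoint"
  else
    # Append the code in parentheses only when one is present.
    echo "HTTP error $status${code:+ ($code)}"
  fi
}
```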

## Example

```bash
curl https://api.anthropic.com/v1/organizations/spend_limits/effective \
    -H 'anthropic-version: 2026-10-21' \
    -H "Authorization: Bearer $ANTHROPIC_API_KEY"
```

### Response (200)

```json
{
  "data": [
    {
      "actor": {
        "deleted": true,
        "email_address": "email_address",
        "name": "name",
        "type": "user_actor",
        "user_id": "user_01WxYzAbCdEfGhJkMnPqRsTu"
      },
      "amount": "50000",
      "auto_raise": {
        "expires_at": "2019-12-27T18:11:19.117Z",
        "reverts_to": {
          "amount": "50000",
          "type": "amount"
        },
        "spend_limit_increase_request_id": "spend_limit_increase_request_id"
      },
      "currency": "USD",
      "period": "daily",
      "period_to_date_spend": "12050.5",
      "scope": {
        "type": "user",
        "user_id": "user_01WxYzAbCdEfGhJkMnPqRsTu"
      },
      "source": {
        "type": "user",
        "user_id": "user_01WxYzAbCdEfGhJkMnPqRsTu"
      },
      "spend_limit_id": "spend_limit_id"
    }
  ],
  "next_page": "next_page"
}
```
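
The amount a member can still spend in a period can be estimated by subtracting `period_to_date_spend` from `amount`, both in minor units. A minimal sketch using the values from the response above, assuming a JSON `null` is passed in as the literal text `null` (`remaining` is a hypothetical helper name):

```bash
# remaining is a hypothetical helper.
# Arguments: amount, period_to_date_spend (both in minor units of `currency`).
remaining() {
  # Assumption: a JSON null amount is passed as the text "null".
  if [ "$1" = "null" ]; then
    echo "no limit for this period"
    return
  fi
  # Spend can carry up to three decimal places, so print three.
  # LC_ALL=C keeps "." as the decimal separator.
  LC_ALL=C awk -v limit="$1" -v spend="$2" \
    'BEGIN { printf "%.3f\n", limit - spend }'
}

remaining 50000 12050.5  # prints 37949.500
remaining null 12050.5   # prints no limit for this period
```

`awk` uses floating-point arithmetic, which suits display better than accounting. A `period_to_date_spend` of `"0"` can also mean the reading is temporarily unavailable, in which case the result overstates what is left.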