---
title: List Eligibility Lists
url: https://platform.claude.com/docs/en/api/beta/user_profiles/eligibility_lists/list
---

# List Eligibility Lists

**GET** `/v1/user_profiles/eligibility_lists`

List the versions of the eligibility list that `policy` names, newest first. To check whether a newer version than the one you hold has been published, send `limit=1` and compare the returned `id` with the `id` you stored. Only platforms that Anthropic has approved for this can call the endpoint.
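
A minimal sketch of that freshness check, assuming the URL and headers from this page's example request. The function name `check_newest` and its output strings are hypothetical, and the `sed` extraction assumes the version's `id` is the only `"id"` key in a one-item response.

```bash
# Hypothetical helper: compare the newest version's id with the one you hold.
# Usage: check_newest <policy> <held_id>
check_newest() {
  local policy="$1" held_id="$2" body newest_id

  # Results are newest first, so limit=1 returns only the newest version.
  body=$(curl -fsS -G https://api.anthropic.com/v1/user_profiles/eligibility_lists \
    -H 'anthropic-version: 2026-10-21' \
    -H 'anthropic-beta: platform-efs-attestation-2026-11-05' \
    -H "Authorization: Bearer $ANTHROPIC_API_KEY" \
    --data-urlencode "policy=$policy" \
    -d 'limit=1') || return 1

  # Assumption: the response holds at most one "id" key.
  newest_id=$(printf '%s\n' "$body" | sed -n 's/.*"id": *"\([^"]*\)".*/\1/p')

  if [ -z "$newest_id" ]; then
    echo "no versions"          # the response held no versions
  elif [ "$newest_id" = "$held_id" ]; then
    echo "unchanged"
  else
    echo "changed: $newest_id"
  fi
}
```

For example, `check_newest efs_edc_20261119 elst_011CZkZEw1jJdr7oATSiWoB2` prints `unchanged` while that version is still the newest. A JSON parser such as `jq` is sturdier than `sed` if one is available.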

## Query parameters

- `policy: string`

  The policy attestation key that names the list. If the value names no list, the response contains no versions.

- `limit: optional number`

  The maximum number of versions to return, from 1 to 1000. Defaults to 20.

  format: int32, maximum: 1000

- `page: optional string`

  The cursor for the page to return, taken from `next_page` in a previous response.

  Leave it out to get the first page.
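
One way to combine `limit` and `page` to walk every version is sketched here. The function name `list_all_ids` is hypothetical, and the text-based parsing assumes that ids and cursors contain no escaped quotes.

```bash
# Hypothetical helper: print the id of every version, newest first.
# Usage: list_all_ids <policy>
list_all_ids() {
  local policy="$1" page="" body

  while :; do
    # The page parameter is sent only once a cursor is known.
    body=$(curl -fsS -G https://api.anthropic.com/v1/user_profiles/eligibility_lists \
      -H 'anthropic-version: 2026-10-21' \
      -H 'anthropic-beta: platform-efs-attestation-2026-11-05' \
      -H "Authorization: Bearer $ANTHROPIC_API_KEY" \
      --data-urlencode "policy=$policy" \
      -d 'limit=1000' \
      ${page:+--data-urlencode "page=$page"}) || return 1

    # Print each "id" value on this page, one per line.
    printf '%s\n' "$body" | grep -o '"id": *"[^"]*"' | cut -d'"' -f4

    # Assumption: the cursor has no escaped quotes. A null next_page does not
    # match the pattern, which leaves page empty and ends the loop.
    page=$(printf '%s\n' "$body" | sed -n 's/.*"next_page": *"\([^"]*\)".*/\1/p')
    [ -n "$page" ] || break
  done
}
```

Using the maximum `limit` of 1000 keeps the number of requests low, and `--data-urlencode` passes the cursor through safely whatever characters it contains.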

## Headers

- `"anthropic-version": optional string`

  The version of the Claude API you want to use.

  Read more about [versioning and our version history](https://platform.claude.com/docs/en/api/versioning?sdk=http).

- `"anthropic-beta": optional array of AnthropicBeta`

  This endpoint is in beta, so requests must send `platform-efs-attestation-2026-11-05` in this header even though the header is marked optional.

  - `string`

  - `"computer-use-2024-10-22"`

  - `"computer-use-2025-01-24"`

  - `"output-128k-2025-02-19"`

  - `"mcp-client-2025-04-04"`

  - `"mcp-client-2025-11-20"`

  - `"dev-full-thinking-2025-05-14"`

  - `"interleaved-thinking-2025-05-14"`

  - `"code-execution-2025-05-22"`

  - `"context-1m-2025-08-07"`

  - `"context-management-2025-06-27"`

  - `"model-context-window-exceeded-2025-08-26"`

  - `"fast-mode-2026-02-01"`

  - `"output-300k-2026-03-24"`

  - `"user-profiles-2026-03-24"`

  - `"user-profiles-2026-08-18"`

  - `"user-profiles-2026-09-04"`

  - `"advisor-tool-2026-03-01"`

  - `"managed-agents-2026-04-01"`

  - `"dreaming-2026-04-21"`

  - `"thinking-token-count-2026-05-13"`

  - `"server-side-fallback-2026-06-01"`

  - `"server-side-fallback-2026-07-01"`

  - `"fallback-credit-2026-06-01"`

  - `"fallback-credit-2026-07-01"`

  - `"agent-memory-2026-07-22"`

  - `"mid-conversation-tool-changes-2026-07-01"`

  - `"compact-2026-01-12"`

  - `"computer-use-2025-11-24"`

  - `"mcp-tunnels-2026-06-22"`

  - `"structured-outputs-2025-11-13"`

  - `"task-budgets-2026-03-13"`

  - `"thinking-display-updates-2026-08-18"`

  - `"mid-conversation-output-config-2026-07-01"`

  - `"thinking-binding-controls-2026-08-01"`

  - `"mid-conversation-system-clear-at-2026-08-21"`

  - `"compact-2026-09-04"`

  - `"inline-tools-2026-09-15"`

  - `"mcp-client-2026-09-15"`

  - `"ce-plugins-2026-09-01"`

  - `"spend-limit-reads-2026-09-26"`

  - `"telemetry-destinations-2026-08-11"`

  - `"webhooks-2026-10-07"`

  - `"admin-user-sign-out-2026-10-08"`

  - `"message-threads-2026-08-12"`

  - `"analytics-usage-cost-2026-08-24"`

  - `"experimental-claude-tag-2026-10-21"`

  - `"admin-ip-allowlist-2026-10-22"`

  - `"ce-claude-code-managed-settings-2026-10-06"`

  - `"ce-connectors-2026-09-16"`

  - `"ce-project-tags-2026-10-09"`

  - `"efs-2026-10-01"`

  - `"google-managed-data-controls-2026-09-01"`

  - `"mcp-client-2026-11-21"`

  - `"platform-efs-attestation-2026-11-05"`

  - `"resumption-2026-10-08"`

  - `"thinking-display-titles-2026-12-01"`

  - `"user-profiles-billing-2026-10-01"`

- `"anthropic-workspace-id": optional string`

  Selects the Workspace for this request. The value is a Workspace ID (for example, `wrkspc_011CZkZaBF1tNoB5wlCeusgy`).

  Only needed for credentials that can act on more than one Workspace. A credential that belongs to a specific Workspace may omit it; if sent, it must match that Workspace.
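
The header rules above can be sketched as a small wrapper that always sends the beta value and adds the Workspace header only when one is given. The function name `list_versions` and its argument order are hypothetical.

```bash
# Hypothetical helper: list versions, optionally for a specific Workspace.
# Usage: list_versions <policy> [workspace_id]
list_versions() {
  local policy="$1" workspace="${2:-}"

  # The beta header is always sent; the Workspace header is added only
  # when workspace is non-empty.
  curl -fsS -G https://api.anthropic.com/v1/user_profiles/eligibility_lists \
    -H 'anthropic-version: 2026-10-21' \
    -H 'anthropic-beta: platform-efs-attestation-2026-11-05' \
    -H "Authorization: Bearer $ANTHROPIC_API_KEY" \
    ${workspace:+-H "anthropic-workspace-id: $workspace"} \
    --data-urlencode "policy=$policy"
}
```

A credential tied to one Workspace can call `list_versions efs_edc_20261119`, while one that spans several would pass the Workspace ID as the second argument.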

## Returns

- `data: array of BetaEligibilityList`

  Versions on this page.

  - `type: "eligibility_list"`

    Object type. Always `eligibility_list`.

  - `id: string`

    Unique identifier for this version, prefixed `elst_`. Every version of a list gets a new identifier.

  - `created_at: string`

    When Anthropic published this version, in RFC 3339 format.

    format: date-time

  - `file: BetaEligibilityListFile`

    The length and hash of this version's file, for checking a downloaded copy.

    - `sha256: string`

      The SHA-256 of the file's bytes, as 64 lowercase hexadecimal characters.

    - `size_bytes: number`

      The file's length in bytes.

      format: int32

  - `policy: string`

    The policy attestation key that names this version's list.

- `next_page: string or null`

  Cursor for the next page, or `null` when there are no more results.
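
The `file.sha256` and `file.size_bytes` fields can be used to check a downloaded copy, roughly as in this sketch. It assumes you already have the file locally and that GNU `sha256sum` is installed; the function name `verify_list_file` is hypothetical.

```bash
# Hypothetical helper: check a local file against file.sha256 and file.size_bytes.
# Usage: verify_list_file <path> <sha256> <size_bytes>
verify_list_file() {
  local path="$1" want_sha="$2" want_size="$3" got_size got_sha

  if [ ! -r "$path" ]; then
    echo "cannot read $path" >&2
    return 2
  fi

  # Compare the length first: it is cheap and catches truncated downloads.
  got_size=$(wc -c < "$path" | tr -d ' ')
  if [ "$got_size" -ne "$want_size" ]; then
    echo "size mismatch"
    return 1
  fi

  # Assumption: sha256sum is available. It prints lowercase hex, matching the field.
  got_sha=$(sha256sum < "$path" | cut -d' ' -f1)
  if [ "$got_sha" != "$want_sha" ]; then
    echo "hash mismatch"
    return 1
  fi

  echo "ok"
}
```

Where `sha256sum` is not installed, `shasum -a 256` prints the digest in the same format.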

## Errors

In addition to the codes listed in this section, any method can return the general [HTTP errors](https://platform.claude.com/docs/en/api/errors?sdk=http).

Each code below is the value of `error.details.error_code` in the response body.

- `authorization_check_unavailable` (HTTP status 503)

  One of the organization's approvals from Anthropic was temporarily unreadable, so the request did nothing. Retry the request, waiting for the `Retry-After` delay first if the response gives one.
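
A minimal sketch of that retry behavior follows. The function name `list_with_retry`, the default of three attempts, and the fallback delay are assumptions, and it only reads `Retry-After` when the value is a number of seconds.

```bash
# Hypothetical helper: retry on authorization_check_unavailable (HTTP 503).
# Usage: list_with_retry <policy> [max_attempts]
list_with_retry() {
  local policy="$1" max="${2:-3}" attempt=1 hdrs body status delay
  hdrs=$(mktemp) || return 2
  body=$(mktemp) || return 2

  while :; do
    # Save headers and body to files; capture only the status code.
    status=$(curl -sS -G https://api.anthropic.com/v1/user_profiles/eligibility_lists \
      -D "$hdrs" -o "$body" -w '%{http_code}' \
      -H 'anthropic-version: 2026-10-21' \
      -H 'anthropic-beta: platform-efs-attestation-2026-11-05' \
      -H "Authorization: Bearer $ANTHROPIC_API_KEY" \
      --data-urlencode "policy=$policy") || status=000

    if [ "$status" = 503 ] && [ "$attempt" -lt "$max" ] &&
      grep -q '"error_code": *"authorization_check_unavailable"' "$body"; then
      # Assumption: Retry-After is in seconds; otherwise the fallback applies.
      delay=$(tr -d '\r' < "$hdrs" | sed -n 's/^[Rr]etry-[Aa]fter: *\([0-9][0-9]*\)$/\1/p')
      # Assumed fallback: wait two seconds per attempt made so far.
      sleep "${delay:-$((attempt * 2))}"
      attempt=$((attempt + 1))
      continue
    fi
    break
  done

  # Print the last response body and succeed only on HTTP 200.
  cat "$body"
  rm -f "$hdrs" "$body"
  [ "$status" = 200 ]
}
```

Matching on `error_code` as well as the status keeps the loop from retrying other failures, which the caller may want to handle differently.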

## Example

```bash
curl -G https://api.anthropic.com/v1/user_profiles/eligibility_lists \
    -H 'anthropic-version: 2026-10-21' \
    -H 'anthropic-beta: platform-efs-attestation-2026-11-05' \
    -H "Authorization: Bearer $ANTHROPIC_API_KEY" \
    -d 'policy=policy'
```

### Response (200)

```json
{
  "data": [
    {
      "id": "elst_011CZkZEw1jJdr7oATSiWoB2",
      "created_at": "2026-11-20T17:00:00Z",
      "file": {
        "sha256": "9f86d081884c7d659a2feaa0c55ad015a3bf4f1b2b0b822cd15d6c15b0f00a08",
        "size_bytes": 5641440
      },
      "policy": "efs_edc_20261119",
      "type": "eligibility_list"
    }
  ],
  "next_page": "next_page"
}
```

## Example (Claude Platform on AWS)

```bash
curl -G https://aws-external-anthropic.$AWS_REGION.api.aws/v1/user_profiles/eligibility_lists \
    -H 'anthropic-version: 2026-10-21' \
    -H 'anthropic-beta: platform-efs-attestation-2026-11-05' \
    --aws-sigv4 "aws:amz:$AWS_REGION:aws-external-anthropic" \
    --user "$AWS_ACCESS_KEY_ID:$AWS_SECRET_ACCESS_KEY" \
    -H "x-amz-security-token: $AWS_SESSION_TOKEN" \
    -H "anthropic-workspace-id: $ANTHROPIC_AWS_WORKSPACE_ID" \
    -d 'policy=policy'
```

## Example (Google Cloud, Anthropic managed)

```bash
curl -G https://claude.googleapis.com/v1/projects/$ANTHROPIC_GOOGLE_CLOUD_PROJECT/locations/global/claudeOrganization/invoke/v1/user_profiles/eligibility_lists \
    -H 'anthropic-version: 2026-10-21' \
    -H 'anthropic-beta: platform-efs-attestation-2026-11-05' \
    -H "Authorization: Bearer $(gcloud auth application-default print-access-token)" \
    -d 'policy=policy'
```