---
title: List Environments
url: https://platform.claude.com/docs/en/api/beta/environments/list
---

# List Environments

**GET** `/v1/environments`

Returns a paginated list of environments.

## Query parameters

- `include_archived: optional boolean`

  Whether to include archived environments in the response.

  default: false

- `limit: optional number`

  Maximum number of environments to return per page.

  default: 20, minimum: 1, maximum: 1000

- `page: optional string`

  Opaque pagination cursor. Pass the `next_page` value from the previous response.
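
A minimal sketch of sending these three parameters with `curl`. The `list_environments` function is a hypothetical helper, not part of any SDK or CLI. It assumes `limit` is an integer and that booleans are sent as the literal strings `true` and `false`; the URL and headers match the example on this page.

```bash
# Hypothetical helper: fetch one page of environments.
# Usage: list_environments [LIMIT] [INCLUDE_ARCHIVED] [PAGE]
list_environments() {
  local limit="${1:-20}" include_archived="${2:-false}" page="${3:-}"

  # Assumption: limit is an integer. Reject anything outside 1 to 1000 locally.
  if ! [ "$limit" -ge 1 ] 2>/dev/null || ! [ "$limit" -le 1000 ]; then
    echo "limit must be an integer from 1 to 1000" >&2
    return 2
  fi

  # Assumption: booleans are serialized as "true" / "false".
  set -- --data-urlencode "limit=$limit" \
         --data-urlencode "include_archived=$include_archived"

  # Send the cursor only when one was given (omit it for the first page).
  if [ -n "$page" ]; then
    set -- "$@" --data-urlencode "page=$page"
  fi

  # -G moves the --data-urlencode pairs into the query string of a GET request.
  curl -sS -G https://api.anthropic.com/v1/environments "$@" \
      -H 'anthropic-version: 2026-10-21' \
      -H 'anthropic-beta: managed-agents-2026-04-01' \
      -H "Authorization: Bearer $ANTHROPIC_API_KEY"
}
```

For example, `list_environments 50 true` requests up to 50 environments, including archived ones. URL-encoding the cursor matters because it is opaque and can contain characters such as `=`.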

## Headers

- `"anthropic-version": optional string`

  The version of the Claude API you want to use.

  Read more about [versioning and the version history](https://platform.claude.com/docs/en/api/versioning?sdk=http).

- `"anthropic-beta": optional array of AnthropicBeta`

  Optional header to specify the beta version(s) you want to use.

  - `string`

  - `"computer-use-2024-10-22"`

  - `"computer-use-2025-01-24"`

  - `"output-128k-2025-02-19"`

  - `"mcp-client-2025-04-04"`

  - `"mcp-client-2025-11-20"`

  - `"dev-full-thinking-2025-05-14"`

  - `"interleaved-thinking-2025-05-14"`

  - `"code-execution-2025-05-22"`

  - `"context-1m-2025-08-07"`

  - `"context-management-2025-06-27"`

  - `"model-context-window-exceeded-2025-08-26"`

  - `"fast-mode-2026-02-01"`

  - `"output-300k-2026-03-24"`

  - `"user-profiles-2026-03-24"`

  - `"user-profiles-2026-08-18"`

  - `"user-profiles-2026-09-04"`

  - `"advisor-tool-2026-03-01"`

  - `"managed-agents-2026-04-01"`

  - `"dreaming-2026-04-21"`

  - `"thinking-token-count-2026-05-13"`

  - `"server-side-fallback-2026-06-01"`

  - `"server-side-fallback-2026-07-01"`

  - `"fallback-credit-2026-06-01"`

  - `"fallback-credit-2026-07-01"`

  - `"agent-memory-2026-07-22"`

  - `"mid-conversation-tool-changes-2026-07-01"`

  - `"compact-2026-01-12"`

  - `"computer-use-2025-11-24"`

  - `"mcp-tunnels-2026-06-22"`

  - `"structured-outputs-2025-11-13"`

  - `"task-budgets-2026-03-13"`

  - `"thinking-display-updates-2026-08-18"`

  - `"mid-conversation-output-config-2026-07-01"`

  - `"thinking-binding-controls-2026-08-01"`

  - `"mid-conversation-system-clear-at-2026-08-21"`

  - `"compact-2026-09-04"`

  - `"inline-tools-2026-09-15"`

  - `"mcp-client-2026-09-15"`

  - `"ce-plugins-2026-09-01"`

  - `"spend-limit-reads-2026-09-26"`

  - `"telemetry-destinations-2026-08-11"`

  - `"webhooks-2026-10-07"`

  - `"admin-user-sign-out-2026-10-08"`

  - `"message-threads-2026-08-12"`

  - `"analytics-usage-cost-2026-08-24"`

  - `"experimental-claude-tag-2026-10-21"`

  - `"admin-ip-allowlist-2026-10-22"`

  - `"ce-claude-code-managed-settings-2026-10-06"`

  - `"ce-connectors-2026-09-16"`

  - `"ce-project-tags-2026-10-09"`

  - `"efs-2026-10-01"`

  - `"google-managed-data-controls-2026-09-01"`

  - `"mcp-client-2026-11-21"`

  - `"platform-efs-attestation-2026-11-05"`

  - `"resumption-2026-10-08"`

  - `"thinking-display-titles-2026-12-01"`

  - `"user-profiles-billing-2026-10-01"`

- `"anthropic-workspace-id": optional string`

  Optional header to select the Workspace for this request. The value is a Workspace ID (for example, `wrkspc_011CZkZaBF1tNoB5wlCeusgy`).

  Only needed for credentials that can act on more than one Workspace. A credential that belongs to a specific Workspace may omit it; if sent, it must match that Workspace.
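
One way to assemble these headers, sketched under stated assumptions: `list_with_headers` is a hypothetical helper, and it assumes multiple beta values can be sent as a single comma-separated `anthropic-beta` header. The Workspace header is sent only when an ID is supplied.

```bash
# Hypothetical helper: list environments with optional headers.
# Usage: list_with_headers WORKSPACE_ID [BETA...]   (pass "" to skip the Workspace)
list_with_headers() {
  local workspace_id="$1" betas
  shift

  # Assumption: the array of betas is sent as one comma-separated value.
  betas=$(IFS=,; printf '%s' "$*")

  set -- -H 'anthropic-version: 2026-10-21' \
         -H "Authorization: Bearer $ANTHROPIC_API_KEY"

  if [ -n "$betas" ]; then
    set -- "$@" -H "anthropic-beta: $betas"
  fi

  # Needed only for credentials that can act on more than one Workspace.
  if [ -n "$workspace_id" ]; then
    set -- "$@" -H "anthropic-workspace-id: $workspace_id"
  fi

  curl -sS "$@" https://api.anthropic.com/v1/environments
}
```

With a credential that belongs to a single Workspace, `list_with_headers "" managed-agents-2026-04-01` omits the Workspace header, which avoids sending a value that does not match.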

## Returns

- `data: array of BetaEnvironment`

  List of environments.

  - `type: "environment"`

    The type of object (always `environment`).

    default: environment

  - `id: string`

    Environment identifier (e.g., `env_...`).

  - `archived_at: string or null`

    RFC 3339 timestamp of when the environment was archived, or `null` if it is not archived.

  - `config: BetaCloudConfig or BetaSelfHostedConfig`

    Environment configuration, either Anthropic Cloud or self-hosted. The nested `type` field identifies which.

    - `BetaCloudConfig object`

      `cloud` environment configuration.

      - `type: "cloud"`

        Environment type.

      - `networking: BetaUnrestrictedNetwork or BetaLimitedNetwork`

        Network configuration policy.

        - `BetaUnrestrictedNetwork object`

          Unrestricted network access.

          - `type: "unrestricted"`

            Network policy type.

        - `BetaLimitedNetwork object`

          Limited network access.

          - `type: "limited"`

            Network policy type.

          - `allow_mcp_servers: boolean`

            Permits outbound access to MCP server endpoints configured on the agent, beyond those listed in the `allowed_hosts` array.

          - `allow_package_managers: boolean`

            Permits outbound access to public package registries (PyPI, npm, etc.) beyond those listed in the `allowed_hosts` array.

          - `allowed_hosts: array of string`

            Domains the container is allowed to reach.

      - `packages: BetaPackages`

        Package manager configuration.

        - `type: optional "packages"`

          Package configuration type.

          default: packages

        - `apt: array of string`

          Ubuntu/Debian packages to install.

        - `cargo: array of string`

          Rust packages to install.

        - `gem: array of string`

          Ruby packages to install.

        - `go: array of string`

          Go packages to install.

        - `npm: array of string`

          Node.js packages to install.

        - `pip: array of string`

          Python packages to install.

    - `BetaSelfHostedConfig object`

      Configuration for self-hosted environments.

      - `type: "self_hosted"`

        Environment type.

  - `created_at: string`

    RFC 3339 timestamp of when the environment was created.

  - `description: string or null`

    User-provided description of the environment, or `null` if unset.

  - `metadata: map[string]`

    User-provided metadata as key-value pairs.

  - `name: string`

    Human-readable name for the environment.

  - `updated_at: string`

    RFC 3339 timestamp of when the environment was last updated.

  - `scope: optional "organization" or "account"`

    The visibility scope for this environment. `organization` means visible to all accounts; `account` means visible only to the owning account.

    - `"organization"`

    - `"account"`

- `next_page: string or null`

  Cursor for fetching the next page of results. Pass this value as the `page` parameter in the next request. If `null`, there are no more results.
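
The `next_page` / `page` cycle can be sketched as a loop. `list_all_environment_ids` is a hypothetical helper; the page size of 100 and the use of `jq` for JSON parsing are assumptions made for illustration.

```bash
# Hypothetical helper: print the ID of every environment, one per line.
# Assumption: jq is installed; 100 is an arbitrary page size within 1 to 1000.
list_all_environment_ids() {
  local page="" body

  while :; do
    set -- --data-urlencode "limit=100"
    if [ -n "$page" ]; then
      set -- "$@" --data-urlencode "page=$page"
    fi

    # --fail makes curl exit non-zero on HTTP errors, which ends the loop.
    body=$(curl -sS --fail -G https://api.anthropic.com/v1/environments "$@" \
        -H 'anthropic-version: 2026-10-21' \
        -H 'anthropic-beta: managed-agents-2026-04-01' \
        -H "Authorization: Bearer $ANTHROPIC_API_KEY") || return 1

    printf '%s\n' "$body" | jq -r '.data[].id'

    # A null next_page becomes an empty string, which marks the last page.
    page=$(printf '%s\n' "$body" | jq -r '.next_page // empty')
    [ -n "$page" ] || break
  done
}
```

The loop stops on a `null` cursor rather than on a short `data` array, because `next_page` is the documented end-of-results signal.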

## Errors

Any method can also return the general [HTTP errors](https://platform.claude.com/docs/en/api/errors?sdk=http).

Each code below is the value of `error.details.error_code` in the response body.

- `claude_code_key_creator_not_member` (HTTP status 400)

  The API key belongs to the Claude Code workspace, and the user who created it is no longer a member of the organization or of that workspace.

- `organization_on_hold` (HTTP status 400)

  Anthropic has disabled the organization for trust and safety reasons. An organization disabled for any other reason, such as billing, does not get this code. `appeal_url`, when present, is where the organization can appeal.
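
Both codes share HTTP status 400, so a client has to read `error.details.error_code` to tell them apart. A minimal sketch follows: `explain_error` and its messages are hypothetical, and `jq` is assumed to be installed.

```bash
# Hypothetical helper: read an error response body on stdin, print a hint.
explain_error() {
  local body code
  body=$(cat)
  code=$(printf '%s\n' "$body" | jq -r '.error.details.error_code // empty')

  case "$code" in
    claude_code_key_creator_not_member)
      echo "Key creator is no longer a member of the organization or workspace."
      ;;
    organization_on_hold)
      echo "Organization is on hold."
      ;;
    *)
      echo "No method-specific error code; check the general HTTP errors."
      ;;
  esac
}
```

To use it, save the body and status separately (for example, with `curl -o body.json -w '%{http_code}'`) and run `explain_error < body.json` when the status is 400.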

## Example

```bash
# Fetch the first page with the defaults (limit 20, archived environments excluded).
curl https://api.anthropic.com/v1/environments \
    -H 'anthropic-version: 2026-10-21' \
    -H 'anthropic-beta: managed-agents-2026-04-01' \
    -H "Authorization: Bearer $ANTHROPIC_API_KEY"
```

### Response (200)

```json
{
  "data": [
    {
      "id": "env_011CZkZ9X2dpNyB7HsEFoRfW",
      "archived_at": null,
      "config": {
        "networking": {
          "allow_mcp_servers": false,
          "allow_package_managers": true,
          "allowed_hosts": [
            "api.example.com"
          ],
          "type": "limited"
        },
        "packages": {
          "apt": [],
          "cargo": [],
          "gem": [],
          "go": [],
          "npm": [],
          "pip": [
            "pandas",
            "numpy"
          ],
          "type": "packages"
        },
        "type": "cloud"
      },
      "created_at": "2026-03-15T10:00:00Z",
      "description": "Python environment with data-analysis packages.",
      "metadata": {},
      "name": "python-data-analysis",
      "type": "environment",
      "updated_at": "2026-03-15T10:00:00Z",
      "scope": "organization"
    }
  ],
  "next_page": "page_MjAyNS0wNS0xNFQwMDowMDowMFo="
}
```
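
`config` and `config.networking` are both unions distinguished by their `type` field, so a client should check `type` before reading variant-specific fields such as `allowed_hosts`. A minimal sketch, assuming `jq` is installed; `summarize_environments` and its output format are hypothetical.

```bash
# Hypothetical helper: read a list response on stdin and print one
# tab-separated line per environment (name, config type, network policy).
summarize_environments() {
  jq -r '
    .data[]
    | (if .config.type == "self_hosted" then
         "-"  # self-hosted configs have no networking field
       elif .config.networking.type == "limited" then
         "limited: " + (.config.networking.allowed_hosts | join(","))
       else
         .config.networking.type
       end) as $network
    | [.name, .config.type, $network]
    | @tsv
  '
}
```

For the sample response above, this prints `python-data-analysis`, `cloud`, and `limited: api.example.com`, separated by tabs.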

## Example (Claude Platform on AWS)

```bash
# Sign the request with AWS SigV4 (--aws-sigv4 requires curl 7.75.0 or later).
curl "https://aws-external-anthropic.$AWS_REGION.api.aws/v1/environments" \
    -H 'anthropic-version: 2026-10-21' \
    -H 'anthropic-beta: managed-agents-2026-04-01' \
    --aws-sigv4 "aws:amz:$AWS_REGION:aws-external-anthropic" \
    --user "$AWS_ACCESS_KEY_ID:$AWS_SECRET_ACCESS_KEY" \
    -H "x-amz-security-token: $AWS_SESSION_TOKEN" \
    -H "anthropic-workspace-id: $ANTHROPIC_AWS_WORKSPACE_ID"
```

## Example (Google Cloud, Anthropic managed)

```bash
# Authenticate with an Application Default Credentials access token from gcloud.
curl "https://claude.googleapis.com/v1/projects/$ANTHROPIC_GOOGLE_CLOUD_PROJECT/locations/global/workspaces/$ANTHROPIC_GOOGLE_CLOUD_WORKSPACE_ID/invoke/v1/environments" \
    -H 'anthropic-version: 2026-10-21' \
    -H 'anthropic-beta: managed-agents-2026-04-01' \
    -H "Authorization: Bearer $(gcloud auth application-default print-access-token)"
```