---
title: List External Keys
url: https://platform.claude.com/docs/en/api/beta/organization/external_keys/list
---

# List External Keys

**GET** `/v1/organizations/external_keys`

List external key configs in the caller's organization.

Results are ordered by creation time (newest first). To fetch the next page,
pass the response's `next_page` cursor as the `page` query parameter.
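
A minimal sketch of walking every page, assuming `curl` and `jq` are installed and `ANTHROPIC_API_KEY` is set. The function name `list_all_external_keys` is hypothetical, and the loop has no retry or backoff handling.

```bash
# Hypothetical helper: print every external key config, one JSON object per line.
# Assumes curl and jq are installed and ANTHROPIC_API_KEY is set.
list_all_external_keys() {
  local page='' body
  while :; do
    # Request the largest allowed page; send the cursor only after the first call.
    set -- --data-urlencode 'limit=100'
    if [ -n "$page" ]; then
      set -- "$@" --data-urlencode "page=$page"
    fi

    body=$(curl --silent --show-error --fail --get \
        https://api.anthropic.com/v1/organizations/external_keys \
        -H 'anthropic-version: 2026-10-21' \
        -H "Authorization: Bearer $ANTHROPIC_API_KEY" \
        "$@") || return 1

    printf '%s\n' "$body" | jq -c '.data[]'

    # A null next_page becomes an empty string, which ends the loop.
    page=$(printf '%s\n' "$body" | jq -r '.next_page // empty')
    [ -n "$page" ] || break
  done
}
```

The cursor is opaque, so the sketch passes it back unchanged and lets `--data-urlencode` handle any escaping.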

## Query parameters

- `limit: optional number`

  Number of results per page.

  default: 20, minimum: 1, maximum: 100

- `page: optional string`

  Opaque cursor from a previous response's `next_page`.
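
The two parameters above can be combined in a single request. This is a sketch, assuming `ANTHROPIC_API_KEY` is set; the name `fetch_keys_page` and the client-side range check are illustrative additions, not part of the API.

```bash
# Hypothetical helper: fetch one page of external key configs.
# Usage: fetch_keys_page [limit] [page]
# Assumes ANTHROPIC_API_KEY is set.
fetch_keys_page() {
  local limit="${1:-20}" page="${2:-}"

  # Reject anything that is not an integer in the documented range 1 to 100.
  if ! { [ "$limit" -ge 1 ] && [ "$limit" -le 100 ]; } 2>/dev/null; then
    echo "limit must be an integer from 1 to 100" >&2
    return 2
  fi

  # Omit the page parameter entirely when no cursor is given.
  set -- --data-urlencode "limit=$limit"
  if [ -n "$page" ]; then
    set -- "$@" --data-urlencode "page=$page"
  fi

  # --get moves the encoded parameters into the query string.
  curl --silent --show-error --fail --get \
      https://api.anthropic.com/v1/organizations/external_keys \
      -H 'anthropic-version: 2026-10-21' \
      -H "Authorization: Bearer $ANTHROPIC_API_KEY" \
      "$@"
}
```

For example, `fetch_keys_page 50` requests the first 50 configs, and `fetch_keys_page 50 "$cursor"` requests the page identified by a saved cursor.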

## Headers

- `"anthropic-version": optional string`

  The version of the Claude API you want to use.

  Read more about [versioning and our version history](https://platform.claude.com/docs/en/api/versioning?sdk=http).

## Returns

- `data: array of BetaExternalKey`

  - `type: "external_key"`

    default: external_key

  - `id: string`

    Identifier of the external key config: a tagged ID prefixed `ekey_`, or, on Claude Platform on AWS, an AWS KMS key's ARN.

  - `attachment: BetaExternalKeyAttachedAttachment or BetaExternalKeyUnattachedAttachment`

    Whether any workspace uses this config to encrypt its data. Live and archived workspaces count (an archived workspace's data remains encrypted under the config); deleted workspaces do not. The encryption path uses only `attached` configs; an `unattached` config is inert and can be deleted.

    - `BetaExternalKeyAttachedAttachment object`

      - `type: "attached"`

        default: attached

    - `BetaExternalKeyUnattachedAttachment object`

      - `type: "unattached"`

        default: unattached

  - `created_at: string`

    format: date-time

  - `display_name: string or null`

    Human-friendly display name. Null if none was set.

  - `geo: string`

    Data residency geo. Selects the region this key is used in.

  - `provider_config: BetaAWSExternalKeyConfig or BetaGCPExternalKeyConfig or BetaAzureExternalKeyConfig`

    The KMS provider and the details used to locate and authenticate to the key.

    - `BetaAWSExternalKeyConfig object`

      - `type: "aws"`

      - `kms_arn: string`

        Full ARN of the AWS KMS key. On Claude Platform on AWS, alias ARNs are rejected, and your organization's own key must be a single-Region key.

        maxLength: 2048

      - `region: optional string or null`

        AWS region. Derived from `kms_arn` if omitted.

      - `role_arn: optional string or null`

        **Deprecated**: Leave this field out.

        IAM role ARN. This field is ignored.

    - `BetaGCPExternalKeyConfig object`

      - `type: "gcp"`

      - `key_name: string`

        Full resource name of the Cloud KMS key.

    - `BetaAzureExternalKeyConfig object`

      - `type: "azure"`

      - `key_name: string`

        Name of the key within the vault.

      - `tenant_id: string`

        Azure AD tenant ID.

      - `vault_uri: string`

        Key Vault data-plane URI: `https://{vault-name}.vault.azure.net` or `https://{hsm-name}.managedhsm.azure.net`.

      - `client_id: optional string or null`

        Azure AD application (client) ID. Omit to use Anthropic's multitenant app. Provide it only when using a single-tenant app registration in the customer's directory.

  - `updated_at: string`

    format: date-time

  - `user_profile_id: string or null`

    ID of the user profile the key is bound to, or null if the key is not bound to one. A bound key can be attached only to a workspace that has the same user profile. An unbound key can be attached only to a workspace that has no user profile.

- `next_page: string or null`

  Opaque cursor for the next page, or null if there are no more results. Pass it as `?page=` to fetch the next page.
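
The `attachment` and `user_profile_id` rules above can be applied to a response with `jq`. This is a minimal sketch, assuming `jq` is installed; both function names are hypothetical, and a matching profile covers only the rule described here, not any other check the API may apply when attaching a key.

```bash
# Hypothetical helper: read a list response on stdin and print the IDs of
# unattached configs, which are inert and can be deleted. Assumes jq is installed.
unattached_key_ids() {
  jq -r '.data[] | select(.attachment.type == "unattached") | .id'
}

# Hypothetical helper: read a list response on stdin and print the IDs of keys
# whose user profile matches a workspace's profile ($1).
# Pass no argument for a workspace that has no user profile.
profile_matching_key_ids() {
  jq -r --arg profile "${1:-}" \
      '.data[] | select((.user_profile_id // "") == $profile) | .id'
}
```

Mapping a null `user_profile_id` to an empty string reduces both binding rules to one equality test: bound keys match only their own profile, and unbound keys match only a workspace with none.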

## Example

```bash
# Fetch the first page (default limit: 20).
curl https://api.anthropic.com/v1/organizations/external_keys \
    -H 'anthropic-version: 2026-10-21' \
    -H "Authorization: Bearer $ANTHROPIC_API_KEY"
```

### Response (200)

```json
{
  "data": [
    {
      "id": "ekey_01SDCCSbTxrXDpWc1phhtcfK",
      "attachment": {
        "type": "attached"
      },
      "created_at": "2024-10-30T23:58:27.427722Z",
      "display_name": "prod-us-key",
      "geo": "us",
      "provider_config": {
        "kms_arn": "arn:aws:kms:us-east-1:111122223333:key/abcd1234-5678-90ab-cdef-000011112222",
        "type": "aws",
        "region": "us-east-1",
        "role_arn": "arn:aws:iam::111122223333:role/anthropic-cmek"
      },
      "type": "external_key",
      "updated_at": "2024-10-30T23:58:27.427722Z",
      "user_profile_id": "uprof_01SDCCSbTxrXDpWc1phhtcfK"
    }
  ],
  "next_page": "next_page"
}
```
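
Because `provider_config` differs by provider, a client needs to branch on its `type` field. A sketch of one way to do that, assuming `jq` is installed; the name `summarize_keys` is hypothetical, and reading the region from the fourth colon-separated ARN field is an assumption about how a missing `region` could be filled in locally.

```bash
# Hypothetical helper: read a list response on stdin and print one
# tab-separated row per key: id, provider, key locator, AWS region.
# Assumes jq is installed.
summarize_keys() {
  jq -r '
    .data[]
    | .provider_config as $p
    | [ .id,
        $p.type,
        # Each provider identifies its key with different fields.
        (if $p.type == "aws" then $p.kms_arn
         elif $p.type == "gcp" then $p.key_name
         elif $p.type == "azure" then "\($p.vault_uri) \($p.key_name)"
         else "-" end),
        # Assumption: fall back to the region field of the ARN (index 3).
        (if $p.type == "aws"
         then ($p.region // ($p.kms_arn | split(":")[3]))
         else "-" end)
      ]
    | @tsv'
}
```

Piping the sample response into `summarize_keys` prints a single row with the key's ID, `aws`, its KMS ARN, and `us-east-1`.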

## Example (Claude Platform on AWS)

```bash
# Sign the request with AWS Signature Version 4 using credentials from the environment.
curl "https://aws-external-anthropic.$AWS_REGION.api.aws/v1/organizations/external_keys" \
    -H 'anthropic-version: 2026-10-21' \
    --aws-sigv4 "aws:amz:$AWS_REGION:aws-external-anthropic" \
    --user "$AWS_ACCESS_KEY_ID:$AWS_SECRET_ACCESS_KEY" \
    -H "x-amz-security-token: $AWS_SESSION_TOKEN" \
    -H "anthropic-workspace-id: $ANTHROPIC_AWS_WORKSPACE_ID"
```
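
AWS session tokens accompany temporary credentials only, so a script may want to send `x-amz-security-token` only when a token is present. A minimal sketch, assuming curl 7.75.0 or later for `--aws-sigv4` and assuming the endpoint also accepts long-term credentials; the name `list_external_keys_aws` is hypothetical.

```bash
# Hypothetical helper: list external keys on Claude Platform on AWS.
# Assumes curl >= 7.75.0 and that the endpoint accepts long-term credentials.
list_external_keys_aws() {
  set -- \
      -H 'anthropic-version: 2026-10-21' \
      --aws-sigv4 "aws:amz:$AWS_REGION:aws-external-anthropic" \
      --user "$AWS_ACCESS_KEY_ID:$AWS_SECRET_ACCESS_KEY" \
      -H "anthropic-workspace-id: $ANTHROPIC_AWS_WORKSPACE_ID"

  # Add the session token header only when temporary credentials are in use.
  if [ -n "${AWS_SESSION_TOKEN:-}" ]; then
    set -- "$@" -H "x-amz-security-token: $AWS_SESSION_TOKEN"
  fi

  curl "https://aws-external-anthropic.$AWS_REGION.api.aws/v1/organizations/external_keys" "$@"
}
```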

## Example (Google Cloud, Anthropic managed)

```bash
# Authenticate with an access token from Application Default Credentials.
curl "https://claude.googleapis.com/v1/projects/$ANTHROPIC_GOOGLE_CLOUD_PROJECT/locations/global/claudeOrganization/invoke/v1/organizations/external_keys" \
    -H 'anthropic-version: 2026-10-21' \
    -H "Authorization: Bearer $(gcloud auth application-default print-access-token)"
```