---
title: List External Storage
url: https://platform.claude.com/docs/en/api/beta/organization/external_storage/list
---

# List External Storage

**GET** `/v1/organizations/external_storage`

List the organization's External Storage, newest first.

## Query parameters

- `limit: optional number`

  Number of results per page.

  default: 20, minimum: 1, maximum: 1000

- `page: optional string`

  Opaque cursor from a previous response's `next_page`.

- `"user_profile_ids[]": optional array of string`

  Returns only External Storage bound to one of these user profile IDs (`uprof_...`). An empty entry matches storage that isn't bound to any user profile. Accepts at most 10 entries, counting repeats.

  maxItems: 10
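
The sketch below shows one way to send the `user_profile_ids[]` filter. It repeats the key once per entry. The helper name `list_storage_for_profiles` is hypothetical, and `limit=100` is an arbitrary choice within the allowed range.

```bash
# Hypothetical helper: list storage bound to any of the given user profile IDs.
# Pass "" as an argument to also match storage bound to no user profile.
list_storage_for_profiles() {
  # The endpoint accepts at most 10 entries, counting repeats.
  if [ "$#" -gt 10 ]; then
    echo "at most 10 user_profile_ids[] entries are allowed" >&2
    return 1
  fi

  local args=(--data-urlencode "limit=100")  # arbitrary page size
  local id
  for id in "$@"; do
    # One repeated key per entry.
    args+=(--data-urlencode "user_profile_ids[]=$id")
  done

  # --get moves the data arguments into the query string of a GET request.
  curl --silent --show-error --fail --get \
      https://api.anthropic.com/v1/organizations/external_storage \
      -H 'anthropic-version: 2026-10-21' \
      -H 'anthropic-beta: efs-2026-10-01' \
      -H "Authorization: Bearer $ANTHROPIC_API_KEY" \
      "${args[@]}"
}
```

For example, `list_storage_for_profiles uprof_01SDCCSbTxrXDpWc1phhtcfK ""` requests storage bound to that profile along with storage bound to no profile.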

## Headers

- `"anthropic-version": optional string`

  The version of the Claude API you want to use.

  Read more about [versioning and our version history](https://platform.claude.com/docs/en/api/versioning?sdk=http).

- `"anthropic-beta": array of AnthropicBeta`

  This endpoint is in beta: requests must send `efs-2026-10-01` in this header.

  - `string`

  - `"computer-use-2024-10-22"`

  - `"computer-use-2025-01-24"`

  - `"output-128k-2025-02-19"`

  - `"mcp-client-2025-04-04"`

  - `"mcp-client-2025-11-20"`

  - `"dev-full-thinking-2025-05-14"`

  - `"interleaved-thinking-2025-05-14"`

  - `"code-execution-2025-05-22"`

  - `"context-1m-2025-08-07"`

  - `"context-management-2025-06-27"`

  - `"model-context-window-exceeded-2025-08-26"`

  - `"fast-mode-2026-02-01"`

  - `"output-300k-2026-03-24"`

  - `"user-profiles-2026-03-24"`

  - `"user-profiles-2026-08-18"`

  - `"user-profiles-2026-09-04"`

  - `"advisor-tool-2026-03-01"`

  - `"managed-agents-2026-04-01"`

  - `"dreaming-2026-04-21"`

  - `"thinking-token-count-2026-05-13"`

  - `"server-side-fallback-2026-06-01"`

  - `"server-side-fallback-2026-07-01"`

  - `"fallback-credit-2026-06-01"`

  - `"fallback-credit-2026-07-01"`

  - `"agent-memory-2026-07-22"`

  - `"mid-conversation-tool-changes-2026-07-01"`

  - `"compact-2026-01-12"`

  - `"computer-use-2025-11-24"`

  - `"mcp-tunnels-2026-06-22"`

  - `"structured-outputs-2025-11-13"`

  - `"task-budgets-2026-03-13"`

  - `"thinking-display-updates-2026-08-18"`

  - `"mid-conversation-output-config-2026-07-01"`

  - `"thinking-binding-controls-2026-08-01"`

  - `"mid-conversation-system-clear-at-2026-08-21"`

  - `"compact-2026-09-04"`

  - `"inline-tools-2026-09-15"`

  - `"mcp-client-2026-09-15"`

  - `"ce-plugins-2026-09-01"`

  - `"spend-limit-reads-2026-09-26"`

  - `"telemetry-destinations-2026-08-11"`

  - `"webhooks-2026-10-07"`

  - `"admin-user-sign-out-2026-10-08"`

  - `"message-threads-2026-08-12"`

  - `"analytics-usage-cost-2026-08-24"`

  - `"experimental-claude-tag-2026-10-21"`

  - `"admin-ip-allowlist-2026-10-22"`

  - `"ce-claude-code-managed-settings-2026-10-06"`

  - `"ce-connectors-2026-09-16"`

  - `"ce-project-tags-2026-10-09"`

  - `"efs-2026-10-01"`

  - `"google-managed-data-controls-2026-09-01"`

  - `"mcp-client-2026-11-21"`

  - `"platform-efs-attestation-2026-11-05"`

  - `"resumption-2026-10-08"`

  - `"thinking-display-titles-2026-12-01"`

  - `"user-profiles-billing-2026-10-01"`

## Returns

- `data: array of BetaExternalStorage`

  - `type: "external_storage"`

    default: external_storage

  - `id: string`

    The External Storage ID, which starts with `estrg_`. When accessed through Claude Platform on AWS, storage whose `provider_config.type` is `aws` uses its bucket ARN as its ID instead: `arn:<partition>:s3:::<bucket_name>`, where `<partition>` is the partition of the bucket's region.

  - `created_at: string`

    format: date-time

  - `display_name: string or null`

    Human-friendly display name. Null if none was set.

  - `provider_config: BetaAWSExternalStorageConfig or BetaGCPExternalStorageConfig`

    - `BetaAWSExternalStorageConfig object`

      An Amazon S3 bucket.

      - `type: "aws"`

        default: aws

      - `account_id: string`

        12-digit ID of the AWS account that owns the bucket.

      - `bucket_name: string`

        The bucket's name, without `s3://`.

      - `region: string`

        The bucket's AWS region.

    - `BetaGCPExternalStorageConfig object`

      A Google Cloud Storage bucket.

      - `type: "gcp"`

        default: gcp

      - `bucket_name: string`

        The bucket's name, without `gs://`.

      - `project_number: string`

        The project number of the Google Cloud project that holds the bucket.

      - `region: string`

        The bucket's Google Cloud region.

  - `setup_template_version: string or null`

    The version of Anthropic's setup template whose IAM role names this storage was using at activation. Null if no version was recorded, for example when the storage isn't activated yet or isn't on S3.

  - `status: BetaPendingConfigurationExternalStorageStatus or BetaAvailableExternalStorageStatus or BetaActiveExternalStorageStatus or BetaDrainingExternalStorageStatus`

    - `BetaPendingConfigurationExternalStorageStatus object`

      The storage isn't verified yet.

      - `type: "pending_configuration"`

        default: pending_configuration

    - `BetaAvailableExternalStorageStatus object`

      The storage is verified, no Workspace has it attached, and Anthropic doesn't use the bucket.

      - `type: "available"`

        default: available

      - `healthy: boolean`

        Whether the bucket passed its latest recorded check. It can stay `true` after the bucket stops working, so don't use it for monitoring.

      - `last_checked_at: string`

        When the bucket's latest recorded check ran, in RFC 3339 format.

        format: date-time

    - `BetaActiveExternalStorageStatus object`

      At least one Workspace has the storage attached.

      - `type: "active"`

        default: active

      - `healthy: boolean`

        Whether the bucket passed its latest recorded check. It can stay `true` after the bucket stops working, so don't use it for monitoring.

      - `last_checked_at: string`

        When the bucket's latest recorded check ran, in RFC 3339 format.

        format: date-time

    - `BetaDrainingExternalStorageStatus object`

      No Workspace has the storage attached. A Workspace can attach it again, unless `removal_started` is true.

      - `type: "draining"`

        default: draining

      - `healthy: boolean`

        Whether the bucket passed its latest recorded check. It can stay `true` after the bucket stops working, so don't use it for monitoring.

      - `last_checked_at: string`

        When the bucket's latest recorded check ran, in RFC 3339 format.

        format: date-time

      - `removal_started: boolean`

        True once a delete request has started removing this storage. Removal can't be undone: the storage can no longer be attached, and another delete request finishes the removal.

        default: false

  - `updated_at: string`

    format: date-time

  - `user_profile_id: string or null`

    The ID of the user profile the storage is bound to (`uprof_...`), or null if it isn't bound to one.

- `next_page: string or null`

  Opaque cursor for the next page, or null if there are no more results. Pass it as `?page=` to fetch the next page.
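
A minimal pagination sketch, assuming `jq` is installed: it feeds each response's `next_page` back as `page` until the cursor is null. The helper name `list_all_external_storage` is hypothetical, and retries and rate-limit handling are left out.

```bash
# Hypothetical helper: print every External Storage object, one JSON object
# per line. Assumes jq is installed.
list_all_external_storage() {
  local cursor="" body args
  while :; do
    args=(--data-urlencode "limit=1000")  # largest allowed page size
    # The first request has no cursor; later requests send the previous one.
    if [ -n "$cursor" ]; then
      args+=(--data-urlencode "page=$cursor")
    fi

    body=$(curl --silent --show-error --fail --get \
        https://api.anthropic.com/v1/organizations/external_storage \
        -H 'anthropic-version: 2026-10-21' \
        -H 'anthropic-beta: efs-2026-10-01' \
        -H "Authorization: Bearer $ANTHROPIC_API_KEY" \
        "${args[@]}") || return 1

    jq -c '.data[]' <<< "$body"

    # A null next_page becomes an empty string, which ends the loop.
    cursor=$(jq -r '.next_page // empty' <<< "$body")
    [ -n "$cursor" ] || break
  done
}
```

Because the cursor is opaque, the sketch URL-encodes it and passes it back unchanged rather than parsing it.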

## Example

```bash
curl https://api.anthropic.com/v1/organizations/external_storage \
    -H 'anthropic-version: 2026-10-21' \
    -H 'anthropic-beta: efs-2026-10-01' \
    -H "Authorization: Bearer $ANTHROPIC_API_KEY"
```

### Response (200)

```json
{
  "data": [
    {
      "id": "estrg_01SDCCSbTxrXDpWc1phhtcfK",
      "created_at": "2024-10-30T23:58:27.427722Z",
      "display_name": "display_name",
      "provider_config": {
        "account_id": "111122223333",
        "bucket_name": "acme-safety-retention",
        "region": "us-east-1",
        "type": "aws"
      },
      "setup_template_version": "2",
      "status": {
        "type": "pending_configuration"
      },
      "type": "external_storage",
      "updated_at": "2024-10-30T23:58:27.427722Z",
      "user_profile_id": "uprof_01SDCCSbTxrXDpWc1phhtcfK"
    }
  ],
  "next_page": "next_page"
}
```
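
Both `provider_config` and `status` are unions distinguished by their `type` field, so some fields exist only on some variants. The sketch below shows one way to flatten a response into tab-separated rows. It assumes `jq` is installed; the helper name `summarize_external_storage` and the column layout are hypothetical.

```bash
# Hypothetical helper: read a list response on stdin and print one row per
# storage: ID, bucket URI, status, last check time, removal_started.
# Assumes jq is installed.
summarize_external_storage() {
  jq -r '
    .data[]
    | [
        .id,
        # bucket_name omits the scheme, so add it back based on the provider.
        ((if .provider_config.type == "aws" then "s3://"
          elif .provider_config.type == "gcp" then "gs://"
          else "" end) + .provider_config.bucket_name),
        .status.type,
        # pending_configuration has no last_checked_at.
        (.status.last_checked_at // "-"),
        # Only draining carries removal_started; treat it as false elsewhere.
        ((.status.removal_started // false) | tostring)
      ]
    | @tsv'
}
```

Piping the sample response into `summarize_external_storage` prints its ID followed by `s3://acme-safety-retention`, `pending_configuration`, `-`, and `false`.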

## Example (Claude Platform on AWS)

```bash
curl "https://aws-external-anthropic.$AWS_REGION.api.aws/v1/organizations/external_storage" \
    -H 'anthropic-version: 2026-10-21' \
    -H 'anthropic-beta: efs-2026-10-01' \
    --aws-sigv4 "aws:amz:$AWS_REGION:aws-external-anthropic" \
    --user "$AWS_ACCESS_KEY_ID:$AWS_SECRET_ACCESS_KEY" \
    -H "x-amz-security-token: $AWS_SESSION_TOKEN" \
    -H "anthropic-workspace-id: $ANTHROPIC_AWS_WORKSPACE_ID"
```
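
Through this endpoint, an S3-backed storage's `id` is its bucket ARN rather than an `estrg_` ID, so a client may need to handle both forms. A minimal sketch of telling them apart follows; the helper name `describe_storage_id` and its output format are hypothetical.

```bash
# Hypothetical helper: classify an External Storage ID and, for the ARN form
# arn:<partition>:s3:::<bucket_name>, print its partition and bucket name.
describe_storage_id() {
  local id=$1 rest
  case $id in
    estrg_*)
      echo "id=$id"
      ;;
    arn:*:s3:::*)
      rest=${id#arn:}  # drop the leading "arn:"
      # The partition runs up to the next colon; the bucket follows ":::".
      echo "partition=${rest%%:*} bucket=${id##*:::}"
      ;;
    *)
      echo "unrecognized ID: $id" >&2
      return 1
      ;;
  esac
}

describe_storage_id 'arn:aws:s3:::acme-safety-retention'
# partition=aws bucket=acme-safety-retention
```

When the full object is available, `provider_config.bucket_name` gives the bucket name directly, so parsing the ARN mainly helps when only the ID is at hand.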