---
title: List Federation Issuers
url: https://platform.claude.com/docs/en/api/beta/organization/federation/issuers/list
---

# List Federation Issuers

**GET** `/v1/organizations/federation_issuers`

**Requires an OAuth access token with the `org:admin` scope**, from `ant auth login --scope org:admin` or a workload identity federation rule; Admin API keys are not accepted. See [Manage WIF with the Admin API](https://platform.claude.com/docs/en/manage-claude/wif-admin-api?sdk=http).

List federation issuers in your organization.

Archived issuers are excluded unless `include_archived=true`.

## Query parameters

- `include_archived: optional boolean`

  Include archived issuers in the results.

  default: false

- `limit: optional number`

  Number of results per page.

  default: 20, minimum: 1, maximum: 100

- `page: optional string`

  Opaque cursor from a previous response's `next_page`.
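
A minimal sketch of passing these three parameters on a single request. The helper name `list_issuers_page` and the variable `ANTHROPIC_OAUTH_TOKEN` (holding the `org:admin` OAuth access token) are hypothetical; the version header value is copied from the Example section.

```bash
# Hypothetical helper: fetch one page of federation issuers.
# ANTHROPIC_OAUTH_TOKEN is an assumed variable name for the org:admin token.
# Usage: list_issuers_page <limit> <include_archived> [cursor]
list_issuers_page() {
  local limit="$1" include_archived="$2" cursor="${3:-}"

  # Check the documented bounds (1-100) before sending the request.
  if [ "$limit" -lt 1 ] || [ "$limit" -gt 100 ]; then
    echo "limit must be between 1 and 100" >&2
    return 1
  fi

  # Collect the query parameters; page is sent only when a cursor is given.
  set -- --data-urlencode "limit=$limit" \
         --data-urlencode "include_archived=$include_archived"
  if [ -n "$cursor" ]; then
    set -- "$@" --data-urlencode "page=$cursor"
  fi

  # --get appends the encoded parameters to the URL as a query string.
  curl --silent --show-error --fail --get "$@" \
    -H 'anthropic-version: 2026-10-21' \
    -H "Authorization: Bearer $ANTHROPIC_OAUTH_TOKEN" \
    https://api.anthropic.com/v1/organizations/federation_issuers
}
```

For example, `list_issuers_page 50 true` requests up to 50 issuers, archived ones included. Because the cursor is opaque, the sketch URL-encodes it instead of assuming it is URL-safe.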

## Headers

- `"anthropic-version": optional string`

  The version of the Claude API you want to use.

  Read more in [versioning and version history](https://platform.claude.com/docs/en/api/versioning?sdk=http).

- `"anthropic-beta": optional array of AnthropicBeta`

  One or more beta versions to enable for this request.

  - `string`

  - `"computer-use-2024-10-22"`

  - `"computer-use-2025-01-24"`

  - `"output-128k-2025-02-19"`

  - `"mcp-client-2025-04-04"`

  - `"mcp-client-2025-11-20"`

  - `"dev-full-thinking-2025-05-14"`

  - `"interleaved-thinking-2025-05-14"`

  - `"code-execution-2025-05-22"`

  - `"context-1m-2025-08-07"`

  - `"context-management-2025-06-27"`

  - `"model-context-window-exceeded-2025-08-26"`

  - `"fast-mode-2026-02-01"`

  - `"output-300k-2026-03-24"`

  - `"user-profiles-2026-03-24"`

  - `"user-profiles-2026-08-18"`

  - `"user-profiles-2026-09-04"`

  - `"advisor-tool-2026-03-01"`

  - `"managed-agents-2026-04-01"`

  - `"dreaming-2026-04-21"`

  - `"thinking-token-count-2026-05-13"`

  - `"server-side-fallback-2026-06-01"`

  - `"server-side-fallback-2026-07-01"`

  - `"fallback-credit-2026-06-01"`

  - `"fallback-credit-2026-07-01"`

  - `"agent-memory-2026-07-22"`

  - `"mid-conversation-tool-changes-2026-07-01"`

  - `"compact-2026-01-12"`

  - `"computer-use-2025-11-24"`

  - `"mcp-tunnels-2026-06-22"`

  - `"structured-outputs-2025-11-13"`

  - `"task-budgets-2026-03-13"`

  - `"thinking-display-updates-2026-08-18"`

  - `"mid-conversation-output-config-2026-07-01"`

  - `"thinking-binding-controls-2026-08-01"`

  - `"mid-conversation-system-clear-at-2026-08-21"`

  - `"compact-2026-09-04"`

  - `"inline-tools-2026-09-15"`

  - `"mcp-client-2026-09-15"`

  - `"ce-plugins-2026-09-01"`

  - `"spend-limit-reads-2026-09-26"`

  - `"telemetry-destinations-2026-08-11"`

  - `"webhooks-2026-10-07"`

  - `"admin-user-sign-out-2026-10-08"`

  - `"message-threads-2026-08-12"`

  - `"analytics-usage-cost-2026-08-24"`

  - `"experimental-claude-tag-2026-10-21"`

  - `"admin-ip-allowlist-2026-10-22"`

  - `"ce-claude-code-managed-settings-2026-10-06"`

  - `"ce-connectors-2026-09-16"`

  - `"ce-project-tags-2026-10-09"`

  - `"efs-2026-10-01"`

  - `"google-managed-data-controls-2026-09-01"`

  - `"mcp-client-2026-11-21"`

  - `"platform-efs-attestation-2026-11-05"`

  - `"resumption-2026-10-08"`

  - `"thinking-display-titles-2026-12-01"`

  - `"user-profiles-billing-2026-10-01"`
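
A small sketch of turning the array of beta names into one header line, assuming multiple values are sent comma-separated. The helper name `beta_header` is hypothetical, and the two values are taken from the list above only to show the format; this page does not state that the endpoint needs either one.

```bash
# Hypothetical helper: join beta names into one anthropic-beta header line.
# Assumption: multiple values are comma-separated in a single header.
beta_header() {
  # "$*" joins the arguments with the first character of IFS.
  local IFS=,
  printf 'anthropic-beta: %s\n' "$*"
}

beta_header "context-1m-2025-08-07" "context-management-2025-06-27"
# → anthropic-beta: context-1m-2025-08-07,context-management-2025-06-27
```

The result can be passed to `curl` as `-H "$(beta_header ...)"`.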

## Returns

- `data: array of BetaFederationIssuer`

  - `type: "federation_issuer"`

    default: federation_issuer

  - `id: string`

    Tagged ID of the federation issuer.

  - `archived_at: string or null`

    When this issuer was archived. If set, all rules referencing this issuer reject token exchange.

    format: date-time

  - `archived_by_actor_id: string or null`

    Tagged ID (`user_`/`svac_`) of the actor that archived this issuer.

  - `check_jti: boolean`

    Whether the jwt-bearer exchange enforces JTI single-use (replay protection) for tokens from this issuer. Applies only to assertions carrying a `jti` claim; tokens without one are accepted without single-use enforcement.

  - `created_at: string`

    When this issuer was created.

    format: date-time

  - `created_by_actor_id: string or null`

    Tagged ID (`user_`/`svac_`) of the actor that created this issuer.

  - `issuer_url: string`

    The expected `iss` claim value. The `iss` claim of an incoming JWT must match it exactly.

  - `jwks: BetaJWKSDiscovery or BetaJWKSExplicitURL or BetaJWKSInline`

    How signing keys are obtained for signature verification.

    - `BetaJWKSDiscovery object`

      JWKS via the issuer's OIDC discovery document.

      - `type: "discovery"`

      - `ca_cert_pem: optional string or null`

        Optional custom CA (PEM) for TLS verification of the JWKS fetch.

        maxLength: 8192

      - `discovery_base: optional string or null`

        Base URL for OIDC discovery. Set when it differs from `issuer_url`.

    - `BetaJWKSExplicitURL object`

      JWKS fetched from a fixed endpoint.

      - `type: "explicit_url"`

      - `url: string`

        JWKS endpoint.

        minLength: 1

      - `ca_cert_pem: optional string or null`

        Optional custom CA (PEM) for TLS verification of the JWKS fetch.

        maxLength: 8192

    - `BetaJWKSInline object`

      JWKS supplied directly; no network fetch.

      - `type: "inline"`

      - `keys: array of map[unknown]`

        Inline JWK objects.

        minItems: 1

  - `jwks_polling_disabled_at: string or null`

    If set, Anthropic's JWKS poller has paused polling for this issuer after repeated fetch failures. Once the upstream JWKS endpoint is fixed, re-enable polling by sending `jwks_polling_disabled: false` in a POST request to the issuer update endpoint. You may need a Console session for this if the issuer backs a rule with any scope other than `workspace:developer` or `workspace:inference`. See [Permissions and constraints](https://platform.claude.com/docs/en/manage-claude/wif-admin-api?sdk=http#permissions-and-constraints).

    format: date-time

  - `max_jwt_lifetime_seconds: number`

    Maximum allowed iat→exp spread for assertions from this issuer (1-176400 seconds, i.e. up to 49h). Assertions must carry both `iat` and `exp`; a missing `iat` is rejected.

  - `name: string`

    Admin-chosen slug identifier.

  - `poll_status: BetaFederationIssuerPollStatus or null`

    Live state of Anthropic's JWKS polling for this issuer. Populated on both single-issuer retrieval and list responses, including archived issuers. Typically null for inline-key issuers (no polling), or when poll status is temporarily unavailable or polling has not started yet.

    - `consecutive_failures: number`

      Consecutive fetch failures since the last success.

    - `last_fetched_at: string or null`

      When the last successful fetch completed.

      format: date-time

    - `next_poll_at: string or null`

      When the next fetch is scheduled. Null if paused.

      format: date-time

  - `updated_at: string`

    When this issuer was last updated.

    format: date-time

  - `updated_by_actor_id: string or null`

    Tagged ID (`user_`/`svac_`) of the actor that last updated this issuer.

- `next_page: string or null`

  Opaque cursor for the next page, or null if there are no more results.
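
The `issuer_url`, `max_jwt_lifetime_seconds`, and `check_jti` fields describe rules applied to incoming assertions. The following is a rough local model of those rules, not Anthropic's implementation: it skips signature verification, and the helper names, the sample timestamps, the 3600-second limit, the inclusive limit check, and the in-memory JTI list are all assumptions.

```bash
# Hypothetical helper: check already-decoded claims against issuer settings.
# Usage: check_claims <issuer_url> <max_lifetime> <iss> <iat> <exp>
check_claims() {
  local issuer_url="$1" max_lifetime="$2" iss="$3" iat="$4" exp="$5"

  # iss must match issuer_url exactly, with no normalization.
  if [ "$iss" != "$issuer_url" ]; then
    echo "reject: iss mismatch"; return 1
  fi
  # Both iat and exp must be present.
  if [ -z "$iat" ] || [ -z "$exp" ]; then
    echo "reject: missing iat or exp"; return 1
  fi
  # Assumption: a spread exactly equal to the limit is allowed.
  if [ $((exp - iat)) -gt "$max_lifetime" ]; then
    echo "reject: lifetime too long"; return 1
  fi
  echo "ok"
}

# Assumption: seen JTIs are kept in a space-delimited string and contain no spaces.
seen_jtis=" "

# Hypothetical helper: succeed on first use of a JTI, fail on reuse.
# Usage: claim_jti <check_jti> <jti>
claim_jti() {
  local check_jti="$1" jti="$2"
  # No enforcement when check_jti is false or the token carries no jti.
  if [ "$check_jti" != "true" ] || [ -z "$jti" ]; then
    return 0
  fi
  case "$seen_jtis" in
    *" $jti "*) return 1 ;;
  esac
  seen_jtis="$seen_jtis$jti "
}

issuer="https://token.actions.githubusercontent.com"
check_claims "$issuer" 3600 "$issuer" 1000 1300            # → ok
check_claims "$issuer" 3600 "$issuer/" 1000 1300 || true   # → reject: iss mismatch
check_claims "$issuer" 3600 "$issuer" 1000 9000 || true    # → reject: lifetime too long
```

Under an exact-match rule, even a trailing slash on `iss` is enough to cause a mismatch.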

## Example

```bash
curl https://api.anthropic.com/v1/organizations/federation_issuers \
    -H 'anthropic-version: 2026-10-21' \
    -H "Authorization: Bearer $ANTHROPIC_API_KEY"
```
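
The request above returns only the first page. One way to walk every page is to feed each `next_page` value back as `page` until it is null, as in this sketch. It assumes `jq` is installed; the helper name `list_all_issuers` and the variable `ANTHROPIC_OAUTH_TOKEN` (holding the `org:admin` token) are hypothetical.

```bash
# Hypothetical helper: print every non-archived issuer, one JSON object per line.
# Assumes jq is installed and ANTHROPIC_OAUTH_TOKEN (assumed name) is set.
list_all_issuers() {
  local url="https://api.anthropic.com/v1/organizations/federation_issuers"
  local cursor="" body

  while :; do
    # Request the maximum page size; send page only after the first request.
    set -- --data-urlencode "limit=100"
    if [ -n "$cursor" ]; then
      set -- "$@" --data-urlencode "page=$cursor"
    fi

    # Stop with a nonzero status if any request fails.
    body="$(curl --silent --show-error --fail --get "$@" \
      -H 'anthropic-version: 2026-10-21' \
      -H "Authorization: Bearer $ANTHROPIC_OAUTH_TOKEN" \
      "$url")" || return 1

    printf '%s\n' "$body" | jq -c '.data[]'

    # A null next_page becomes an empty string, which ends the loop.
    cursor="$(printf '%s\n' "$body" | jq -r '.next_page // empty')"
    [ -n "$cursor" ] || break
  done
}
```

For example, `list_all_issuers | jq -r '.name'` prints each issuer's name. Each individual page has the shape shown in the response below.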

### Response (200)

```json
{
  "data": [
    {
      "id": "fdis_01SDCCSbTxrXDpWc1phhtcfK",
      "archived_at": "2019-12-27T18:11:19.117Z",
      "archived_by_actor_id": "archived_by_actor_id",
      "check_jti": true,
      "created_at": "2024-10-30T23:58:27.427722Z",
      "created_by_actor_id": "created_by_actor_id",
      "issuer_url": "https://token.actions.githubusercontent.com",
      "jwks": {
        "type": "discovery",
        "ca_cert_pem": "ca_cert_pem",
        "discovery_base": "discovery_base"
      },
      "jwks_polling_disabled_at": "2019-12-27T18:11:19.117Z",
      "max_jwt_lifetime_seconds": 0,
      "name": "github-actions",
      "poll_status": {
        "consecutive_failures": 0,
        "last_fetched_at": "2019-12-27T18:11:19.117Z",
        "next_poll_at": "2019-12-27T18:11:19.117Z"
      },
      "type": "federation_issuer",
      "updated_at": "2024-10-30T23:58:27.427722Z",
      "updated_by_actor_id": "updated_by_actor_id"
    }
  ],
  "next_page": "next_page"
}
```
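
A sketch of reading a response like this one: it branches on `jwks.type` to find the key source and combines the archive and polling fields into one status. It assumes `jq` is installed; the helper name `summarize_issuers`, the status labels, their precedence, and the fallback from `discovery_base` to `issuer_url` are illustrative assumptions, not part of the API.

```bash
# Hypothetical helper: read a list response on stdin and print
# name, key source, and status as tab-separated columns. Assumes jq.
summarize_issuers() {
  jq -r '
    .data[]
    | [
        .name,
        # Key source depends on the jwks variant.
        # Assumption: discovery falls back to issuer_url when discovery_base is null.
        (if .jwks.type == "discovery" then (.jwks.discovery_base // .issuer_url)
         elif .jwks.type == "explicit_url" then .jwks.url
         elif .jwks.type == "inline" then "inline (\(.jwks.keys | length) keys)"
         else "unknown" end),
        # Illustrative status labels; the first matching condition wins.
        (if .archived_at != null then "archived"
         elif .jwks_polling_disabled_at != null then "polling paused"
         elif .poll_status == null then "no poll status"
         elif .poll_status.consecutive_failures > 0 then "failing"
         else "ok" end)
      ]
    | @tsv'
}
```

Pipe the `curl` output into `summarize_issuers` to spot issuers whose polling needs re-enabling. A null `poll_status` gets its own label rather than counting as a failure, since it is expected for inline-key issuers.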