---
title: List Federation Rule Workspaces
url: https://platform.claude.com/docs/en/api/beta/organization/federation/rules/workspaces/list
---

# List Federation Rule Workspaces

**GET** `/v1/organizations/federation_rules/{federation_rule_id}/workspaces`

**Requires an OAuth access token with the `org:admin` scope**, from `ant auth login --scope org:admin` or a workload identity federation rule; Admin API keys are not accepted. See [Manage WIF with the Admin API](https://platform.claude.com/docs/en/manage-claude/wif-admin-api?sdk=http).

List workspaces where this federation rule is enabled.

Returns all workspace enablements in a single response: the `limit` and
`page` parameters are accepted but have no effect, and `next_page` is
always `null`. Only explicit per-workspace enablements are included. If a
rule uses `applies_to_all_workspaces` or a legacy single `workspace_id`,
read those fields on the rule itself, because this list does not reflect them.
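
Because this list covers explicit enablements only, deciding whether a rule reaches a given workspace likely means combining it with the two fields on the rule. The following is a minimal sketch of that check, assuming any one of the three sources is enough to cover a workspace. The function name, its arguments, and the `ws_*` IDs are hypothetical.

```bash
# Hypothetical helper: succeeds (exit 0) if the rule appears to cover the workspace.
# Assumption: any one of the three sources is sufficient.
#   $1   workspace ID to check
#   $2   the rule's applies_to_all_workspaces value ("true" or "false")
#   $3   the rule's legacy workspace_id ("" if unset)
#   $4+  workspace_id values returned by this endpoint
rule_covers_workspace() {
  target="$1"
  applies_to_all="$2"
  legacy_id="$3"
  shift 3

  # Rule-level flag, read from the rule itself.
  if [ "$applies_to_all" = "true" ]; then
    return 0
  fi

  # Legacy single workspace, also read from the rule itself.
  if [ -n "$legacy_id" ] && [ "$legacy_id" = "$target" ]; then
    return 0
  fi

  # Explicit enablements, as listed by this endpoint.
  for id in "$@"; do
    if [ "$id" = "$target" ]; then
      return 0
    fi
  done
  return 1
}

# The IDs below are made-up placeholders.
if rule_covers_workspace "ws_b" "false" "" "ws_a" "ws_b"; then
  echo "covered"   # prints: covered
else
  echo "not covered"
fi
```

Under this reading, an empty `data` array does not by itself mean the rule is unused.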

## Path parameters

- `federation_rule_id: string`

  ID of the federation rule.

## Query parameters

- `limit: optional number`

  Number of results per page. Accepted, but has no effect on this endpoint.

  default: 20, minimum: 1, maximum: 100

- `page: optional string`

  Opaque cursor from a previous response's `next_page`. Accepted, but has no effect on this endpoint.

## Headers

- `"anthropic-version": optional string`

  The version of the Claude API you want to use.

  Read more about [versioning and our version history](https://platform.claude.com/docs/en/api/versioning?sdk=http).

- `"anthropic-beta": optional array of AnthropicBeta`

  Optional header to specify the beta version(s) you want to use.

  - `string`

  - `"computer-use-2024-10-22"`

  - `"computer-use-2025-01-24"`

  - `"output-128k-2025-02-19"`

  - `"mcp-client-2025-04-04"`

  - `"mcp-client-2025-11-20"`

  - `"dev-full-thinking-2025-05-14"`

  - `"interleaved-thinking-2025-05-14"`

  - `"code-execution-2025-05-22"`

  - `"context-1m-2025-08-07"`

  - `"context-management-2025-06-27"`

  - `"model-context-window-exceeded-2025-08-26"`

  - `"fast-mode-2026-02-01"`

  - `"output-300k-2026-03-24"`

  - `"user-profiles-2026-03-24"`

  - `"user-profiles-2026-08-18"`

  - `"user-profiles-2026-09-04"`

  - `"advisor-tool-2026-03-01"`

  - `"managed-agents-2026-04-01"`

  - `"dreaming-2026-04-21"`

  - `"thinking-token-count-2026-05-13"`

  - `"server-side-fallback-2026-06-01"`

  - `"server-side-fallback-2026-07-01"`

  - `"fallback-credit-2026-06-01"`

  - `"fallback-credit-2026-07-01"`

  - `"agent-memory-2026-07-22"`

  - `"mid-conversation-tool-changes-2026-07-01"`

  - `"compact-2026-01-12"`

  - `"computer-use-2025-11-24"`

  - `"mcp-tunnels-2026-06-22"`

  - `"structured-outputs-2025-11-13"`

  - `"task-budgets-2026-03-13"`

  - `"thinking-display-updates-2026-08-18"`

  - `"mid-conversation-output-config-2026-07-01"`

  - `"thinking-binding-controls-2026-08-01"`

  - `"mid-conversation-system-clear-at-2026-08-21"`

  - `"compact-2026-09-04"`

  - `"inline-tools-2026-09-15"`

  - `"mcp-client-2026-09-15"`

  - `"ce-plugins-2026-09-01"`

  - `"spend-limit-reads-2026-09-26"`

  - `"telemetry-destinations-2026-08-11"`

  - `"webhooks-2026-10-07"`

  - `"admin-user-sign-out-2026-10-08"`

  - `"message-threads-2026-08-12"`

  - `"analytics-usage-cost-2026-08-24"`

  - `"experimental-claude-tag-2026-10-21"`

  - `"admin-ip-allowlist-2026-10-22"`

  - `"ce-claude-code-managed-settings-2026-10-06"`

  - `"ce-connectors-2026-09-16"`

  - `"ce-project-tags-2026-10-09"`

  - `"efs-2026-10-01"`

  - `"google-managed-data-controls-2026-09-01"`

  - `"mcp-client-2026-11-21"`

  - `"platform-efs-attestation-2026-11-05"`

  - `"resumption-2026-10-08"`

  - `"thinking-display-titles-2026-12-01"`

  - `"user-profiles-billing-2026-10-01"`
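
`anthropic-beta` is typed as an array but travels as an HTTP header. The following is a small sketch of building that header line, assuming multiple values are sent comma-separated in a single header. The `beta_header` helper is hypothetical, and the two values are taken from the list above only for illustration.

```bash
# Hypothetical helper: join beta names into one header line.
# Assumption: multiple values are comma-separated in a single header.
beta_header() {
  (
    # The subshell keeps the IFS change local; "$*" joins arguments with it.
    IFS=,
    printf 'anthropic-beta: %s\n' "$*"
  )
}

beta_header "context-1m-2025-08-07" "mcp-client-2025-04-04"
# prints: anthropic-beta: context-1m-2025-08-07,mcp-client-2025-04-04
```

The result can be passed to curl as `-H "$(beta_header NAME1 NAME2)"`. The header is optional, so omit it when no beta is needed.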

## Returns

- `data: array of BetaFederationRuleWorkspace`

  - `type: "federation_rule_workspace"`

    default: federation_rule_workspace

  - `created_at: string`

    When this workspace was enabled for the rule.

    format: date-time

  - `created_by_actor_id: string or null`

    Tagged ID (`user_...` or `svac_...`) of the actor that enabled this workspace for the rule, if known.

  - `federation_rule_id: string`

    Tagged ID of the federation rule.

  - `workspace_id: string`

    Tagged ID of the workspace this rule is enabled for.

  - `workspace_name: string or null`

    Workspace display name. Populated when listing; null in the enable response.

- `next_page: string or null`

  Opaque cursor for the next page. Always null for this endpoint, which returns all results in a single response.
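
`created_by_actor_id` can carry either of two prefixes or be null, so callers should handle each case. The following is a minimal sketch that branches on the prefix, assuming a JSON null reaches the shell as the string `null` or as an empty string. The `actor_kind` helper, its output labels, and the sample IDs are hypothetical.

```bash
# Hypothetical helper: classify a created_by_actor_id value by its prefix.
# Assumption: JSON null arrives as "null" or as an empty string.
actor_kind() {
  case "$1" in
    user_*) echo "user" ;;
    svac_*) echo "svac" ;;
    "" | null) echo "unknown" ;;   # the actor is not known
    *) echo "unrecognized" ;;      # a prefix not documented on this page
  esac
}

# The IDs below are made-up placeholders.
actor_kind "user_example"   # prints: user
actor_kind "svac_example"   # prints: svac
actor_kind "null"           # prints: unknown
```

The fallback branch keeps an undocumented prefix distinct from a null value.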

## Example

```bash
curl https://api.anthropic.com/v1/organizations/federation_rules/$FEDERATION_RULE_ID/workspaces \
    -H 'anthropic-version: 2026-10-21' \
    -H "Authorization: Bearer $ANTHROPIC_API_KEY"
```

### Response (200)

```json
{
  "data": [
    {
      "created_at": "2024-10-30T23:58:27.427722Z",
      "created_by_actor_id": "created_by_actor_id",
      "federation_rule_id": "federation_rule_id",
      "type": "federation_rule_workspace",
      "workspace_id": "workspace_id",
      "workspace_name": "workspace_name"
    }
  ],
  "next_page": "next_page"
}
```
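
Since every enablement arrives in one response, the workspace IDs can be collected without a pagination loop. The following is a rough sketch using text matching rather than a JSON parser, assuming each `workspace_id` key and its value sit on the same line and the IDs contain no quotes. The `workspace_ids` helper and the trimmed sample response are hypothetical.

```bash
# Hypothetical helper: read a response on stdin, print one workspace_id per line.
# Assumption: each key and its value share a line, and IDs contain no quotes.
workspace_ids() {
  # grep isolates each "workspace_id": "..." pair; sed keeps only the value.
  grep -o '"workspace_id":[[:space:]]*"[^"]*"' | sed 's/.*"\([^"]*\)"$/\1/'
}

# Made-up response, trimmed to the fields that matter here.
sample_response='{
  "data": [
    {"workspace_id": "ws_a", "workspace_name": "Alpha"},
    {"workspace_id": "ws_b", "workspace_name": "Beta"}
  ],
  "next_page": null
}'

printf '%s\n' "$sample_response" | workspace_ids
# prints:
# ws_a
# ws_b
```

Piping the curl output into `workspace_ids` works the same way. For anything beyond a quick check, a real JSON parser such as `jq` is the safer choice.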