---
title: List Federation Rules
url: https://platform.claude.com/docs/en/api/beta/organization/federation/rules/list
---

# List Federation Rules

**GET** `/v1/organizations/federation_rules`

**Requires an OAuth access token with the `org:admin` scope**, obtained from `ant auth login --scope org:admin` or through a workload identity federation (WIF) rule; Admin API keys are not accepted. See [Manage WIF with the Admin API](https://platform.claude.com/docs/en/manage-claude/wif-admin-api?sdk=http).

List federation rules in your organization.

Optionally filter by issuer with `issuer_id`. Archived rules are excluded
unless `include_archived=true`.
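
The two filters can be combined in one request. A minimal sketch, with the `org:admin` token in `ANTHROPIC_AUTH_TOKEN`; the function name `list_rules_for_issuer` is hypothetical, and the `anthropic-version` value is the one used in this page's example request.

```bash
# Hypothetical helper: list the rules that reference one issuer.
# $1 = issuer ID, $2 = "true" to include archived rules (defaults to "false").
# ANTHROPIC_AUTH_TOKEN holds an OAuth token with the org:admin scope.
list_rules_for_issuer() {
  # --get sends the --data-urlencode pairs as a query string instead of a request body.
  curl --silent --show-error --fail --get \
    https://api.anthropic.com/v1/organizations/federation_rules \
    -H 'anthropic-version: 2026-10-21' \
    -H "Authorization: Bearer $ANTHROPIC_AUTH_TOKEN" \
    --data-urlencode "issuer_id=$1" \
    --data-urlencode "include_archived=${2:-false}"
}
```

For example, `list_rules_for_issuer "$ISSUER_ID" true` requests the first page of both active and archived rules for that issuer.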

## Query parameters

- `include_archived: optional boolean`

  Include archived rules in the results.

  default: false

- `issuer_id: optional string`

  Filter to rules referencing this federation issuer.

- `limit: optional number`

  Number of results per page.

  default: 20, minimum: 1, maximum: 100

- `page: optional string`

  Opaque cursor taken from the `next_page` field of a previous response.
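
Together, `limit` and `page` support cursor pagination: pass each response's `next_page` back as `page` until it is null. One way to sketch that loop follows; the function name `list_all_rule_pages` is hypothetical, and the `sed` extraction assumes the cursor contains no escaped characters.

```bash
# Hypothetical helper: print the JSON body of every page of federation rules.
# ANTHROPIC_AUTH_TOKEN holds an OAuth token with the org:admin scope.
list_all_rule_pages() {
  local cursor='' body
  while :; do
    # Rebuild the query arguments; omit `page` on the first request.
    set -- --data-urlencode 'limit=100'
    if [ -n "$cursor" ]; then
      set -- "$@" --data-urlencode "page=$cursor"
    fi

    body=$(curl --silent --show-error --fail --get \
      https://api.anthropic.com/v1/organizations/federation_rules \
      -H 'anthropic-version: 2026-10-21' \
      -H "Authorization: Bearer $ANTHROPIC_AUTH_TOKEN" \
      "$@") || return 1
    printf '%s\n' "$body"

    # Assumption: the cursor has no escaped characters and no nested key is named next_page.
    # A null next_page does not match the pattern, so the cursor becomes empty.
    cursor=$(printf '%s\n' "$body" \
      | sed -n 's/.*"next_page": *"\([^"]*\)".*/\1/p' | tail -n 1)
    [ -n "$cursor" ] || break
  done
}
```

Requesting the maximum `limit` of 100 keeps the number of round trips low. The `sed` pattern only avoids an extra dependency; a JSON parser such as `jq` is sturdier for production scripts.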

## Headers

- `"anthropic-version": optional string`

  The version of the Claude API you want to use.

  Read more about [versioning and our version history](https://platform.claude.com/docs/en/api/versioning?sdk=http).

- `"anthropic-beta": optional array of AnthropicBeta`

  Optional header specifying one or more beta versions to use.

  - `string`

  - `"computer-use-2024-10-22"`

  - `"computer-use-2025-01-24"`

  - `"output-128k-2025-02-19"`

  - `"mcp-client-2025-04-04"`

  - `"mcp-client-2025-11-20"`

  - `"dev-full-thinking-2025-05-14"`

  - `"interleaved-thinking-2025-05-14"`

  - `"code-execution-2025-05-22"`

  - `"context-1m-2025-08-07"`

  - `"context-management-2025-06-27"`

  - `"model-context-window-exceeded-2025-08-26"`

  - `"fast-mode-2026-02-01"`

  - `"output-300k-2026-03-24"`

  - `"user-profiles-2026-03-24"`

  - `"user-profiles-2026-08-18"`

  - `"user-profiles-2026-09-04"`

  - `"advisor-tool-2026-03-01"`

  - `"managed-agents-2026-04-01"`

  - `"dreaming-2026-04-21"`

  - `"thinking-token-count-2026-05-13"`

  - `"server-side-fallback-2026-06-01"`

  - `"server-side-fallback-2026-07-01"`

  - `"fallback-credit-2026-06-01"`

  - `"fallback-credit-2026-07-01"`

  - `"agent-memory-2026-07-22"`

  - `"mid-conversation-tool-changes-2026-07-01"`

  - `"compact-2026-01-12"`

  - `"computer-use-2025-11-24"`

  - `"mcp-tunnels-2026-06-22"`

  - `"structured-outputs-2025-11-13"`

  - `"task-budgets-2026-03-13"`

  - `"thinking-display-updates-2026-08-18"`

  - `"mid-conversation-output-config-2026-07-01"`

  - `"thinking-binding-controls-2026-08-01"`

  - `"mid-conversation-system-clear-at-2026-08-21"`

  - `"compact-2026-09-04"`

  - `"inline-tools-2026-09-15"`

  - `"mcp-client-2026-09-15"`

  - `"ce-plugins-2026-09-01"`

  - `"spend-limit-reads-2026-09-26"`

  - `"telemetry-destinations-2026-08-11"`

  - `"webhooks-2026-10-07"`

  - `"admin-user-sign-out-2026-10-08"`

  - `"message-threads-2026-08-12"`

  - `"analytics-usage-cost-2026-08-24"`

  - `"experimental-claude-tag-2026-10-21"`

  - `"admin-ip-allowlist-2026-10-22"`

  - `"ce-claude-code-managed-settings-2026-10-06"`

  - `"ce-connectors-2026-09-16"`

  - `"ce-project-tags-2026-10-09"`

  - `"efs-2026-10-01"`

  - `"google-managed-data-controls-2026-09-01"`

  - `"mcp-client-2026-11-21"`

  - `"platform-efs-attestation-2026-11-05"`

  - `"resumption-2026-10-08"`

  - `"thinking-display-titles-2026-12-01"`

  - `"user-profiles-billing-2026-10-01"`
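
Because `anthropic-beta` is typed as an array, several values may need to share one header line. A small sketch, assuming the values are joined with commas; the function name `beta_header` is hypothetical, and the two values are arbitrary picks from the list above rather than betas this endpoint requires.

```bash
# Hypothetical helper: build one anthropic-beta header line from its arguments.
# Assumption: multiple beta values are sent as a comma-separated list.
beta_header() {
  local IFS=,   # "$*" joins the arguments with the first character of IFS
  printf 'anthropic-beta: %s\n' "$*"
}

beta_header compact-2026-01-12 efs-2026-10-01
# prints: anthropic-beta: compact-2026-01-12,efs-2026-10-01
```

The result can be passed to curl as `-H "$(beta_header compact-2026-01-12 efs-2026-10-01)"`.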

## Returns

- `data: array of BetaFederationRule`

  - `type: "federation_rule"`

    default: federation_rule

  - `id: string`

    Tagged ID of the federation rule.

  - `applies_to_all_workspaces: boolean`

    When true, this rule is enabled for every workspace in the org (including ones created after the rule). `workspace_ids` is ignored at exchange time.

  - `archived_at: string or null`

    If set, this rule is archived and rejects token exchange.

    format: date-time

  - `archived_by_actor_id: string or null`

    Tagged ID (`user_`/`svac_`) of the actor that archived this rule.

  - `attributes: map[string] or null`

    CEL expressions that extract named values from claims. Not yet supported; always null.

  - `created_at: string`

    When this rule was created.

    format: date-time

  - `created_by_actor_id: string or null`

    Tagged ID (`user_`/`svac_`) of the actor that created this rule.

  - `description: string or null`

    Optional free-text description.

  - `issuer_id: string`

    Tagged ID of the issuer whose tokens this rule accepts.

  - `issuer_name: string or null`

    Issuer's display name at read time.

  - `match: BetaFederationRuleMatch`

    Conditions the verified JWT must satisfy for this rule to apply. All populated matcher fields must pass.

    - `audience: optional string or null`

      Exact match against the `aud` claim (or against any of its elements if `aud` is an array). When omitted, the JWT's `aud` must still equal Anthropic's expected audience for the issuer; setting this field overrides that default.

      maxLength: 1024

    - `claims: optional map[string] or null`

      Exact-match `{claim: value}` pairs against top-level claims. Only string-valued claims can be matched; use `condition` for non-string claims.

    - `condition: optional string or null`

      CEL expression over claims for logic the structural fields can't express. Must evaluate to a boolean and may reference only the `claims` variable; a constant-true expression (such as `true`) is rejected with 400.

      maxLength: 4096

    - `subject_prefix: optional string or null`

      Matches the verified JWT's `sub` claim. The match is exact unless the value ends with `*`, in which case it is a prefix match. Example: `repo:my-org/my-repo:ref:refs/heads/main`.

      maxLength: 1024

  - `name: string`

    Admin-chosen slug identifier.

  - `oauth_scope: string`

    Space-separated OAuth scopes granted on the minted token.

  - `target: BetaServiceAccountTarget`

    What this rule targets. Check `type` before reading the other fields. Tokens minted via a rule whose target `type` is `service_account` act as that service account.

    - `type: "service_account"`

    - `service_account_id: string`

      Tagged ID of the service account to mint tokens for.

    - `service_account_name: optional string or null`

      Service account's display name at read time. Ignored on writes.

  - `token_lifetime_seconds: number`

    Lifetime in seconds of access tokens minted via this rule. Minted tokens are capped at `max(60, min(this value, 2 × remaining assertion validity))` seconds.

  - `updated_at: string`

    When this rule was last updated.

    format: date-time

  - `updated_by_actor_id: string or null`

    Tagged ID (`user_`/`svac_`) of the actor that last updated this rule.

  - `workspace_id: string or null`

    Legacy single-workspace binding. Prefer `workspace_ids` and the `/federation_rules/{federation_rule_id}/workspaces` sub-resource for managing workspace enablement.

  - `workspace_ids: array of string`

    Tagged IDs of the workspaces this rule is enabled for. May be empty for older rules that only carry the legacy `workspace_id` binding. Ignored at exchange time when `applies_to_all_workspaces` is true (the list may still be non-empty).

- `next_page: string or null`

  Opaque cursor for the next page, or null if there are no more results.
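
Three of the field descriptions above encode small rules that are easier to check with concrete inputs: `subject_prefix` matching, the `token_lifetime_seconds` cap, and workspace enablement. The sketch below is a local reading of those descriptions, not the server's implementation; all function names and sample values are hypothetical, and the legacy `workspace_id` binding is not modeled.

```bash
# Hypothetical: succeed if a JWT `sub` ($2) satisfies subject_prefix ($1).
subject_matches() {
  local pattern="$1" sub="$2" prefix
  case "$pattern" in
    *\*)
      prefix=${pattern%?}           # drop the trailing *
      case "$sub" in
        "$prefix"*) return 0 ;;     # quoted, so the prefix is compared literally
        *) return 1 ;;
      esac
      ;;
    *) [ "$sub" = "$pattern" ] ;;   # no trailing *: exact match
  esac
}

# Hypothetical: print max(60, min(token_lifetime_seconds, 2 * remaining validity)).
# $1 = token_lifetime_seconds, $2 = remaining assertion validity in seconds.
token_cap_seconds() {
  local lifetime="$1" doubled=$(( 2 * $2 )) cap
  cap=$(( lifetime < doubled ? lifetime : doubled ))
  echo $(( cap > 60 ? cap : 60 ))
}

# Hypothetical: succeed if the rule is enabled for a workspace.
# $1 = applies_to_all_workspaces, $2 = workspace ID, remaining args = workspace_ids.
# Assumption: the legacy workspace_id binding is left out.
enabled_for_workspace() {
  local applies_to_all="$1" workspace="$2" id
  shift 2
  if [ "$applies_to_all" = true ]; then
    return 0                        # workspace_ids is ignored in this case
  fi
  for id in "$@"; do
    if [ "$id" = "$workspace" ]; then
      return 0
    fi
  done
  return 1
}

token_cap_seconds 3600 300    # prints 600: limited by the assertion's remaining validity
token_cap_seconds 3600 10     # prints 60: raised to the 60-second floor
token_cap_seconds 3600 7200   # prints 3600: limited by the rule's own lifetime
```

Under this reading, `repo:my-org/my-repo:*` matches any subject in that repository, while `repo:my-org/my-repo:ref:refs/heads/main` matches only that exact subject.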

## Example

```bash
curl https://api.anthropic.com/v1/organizations/federation_rules \
    -H 'anthropic-version: 2026-10-21' \
    -H "Authorization: Bearer $ANTHROPIC_API_KEY"
```

### Response (200)

```json
{
  "data": [
    {
      "id": "fdrl_01SDCCSbTxrXDpWc1phhtcfK",
      "applies_to_all_workspaces": true,
      "archived_at": "2019-12-27T18:11:19.117Z",
      "archived_by_actor_id": "archived_by_actor_id",
      "attributes": {
        "foo": "string"
      },
      "created_at": "2024-10-30T23:58:27.427722Z",
      "created_by_actor_id": "created_by_actor_id",
      "description": "description",
      "issuer_id": "issuer_id",
      "issuer_name": "issuer_name",
      "match": {
        "audience": "audience",
        "claims": {
          "foo": "string"
        },
        "condition": "condition",
        "subject_prefix": "subject_prefix"
      },
      "name": "prod-deploy-pipeline",
      "oauth_scope": "oauth_scope",
      "target": {
        "service_account_id": "svac_01SDCCSbTxrXDpWc1phhtcfK",
        "type": "service_account",
        "service_account_name": "service_account_name"
      },
      "token_lifetime_seconds": 0,
      "type": "federation_rule",
      "updated_at": "2024-10-30T23:58:27.427722Z",
      "updated_by_actor_id": "updated_by_actor_id",
      "workspace_id": "workspace_id",
      "workspace_ids": [
        "string"
      ]
    }
  ],
  "next_page": "next_page"
}
```