---
title: List Files
url: https://platform.claude.com/docs/en/api/beta/files/list
---

# List Files

**GET** `/v1/files`

Returns metadata for the files visible to the request's credentials, one page at a time.

## Query parameters

- `"ids[]": optional array of string`

  Restricts the result set to Files whose `id` is in this list. Accepts at most 100 entries after de-duplication. Mutually exclusive with `page` and `limit`. When supplied, the response is always a single page (`next_page` is null). IDs that do not resolve to a visible File, including deleted Files, are silently omitted.

- `limit: optional number`

  Number of items to return per page.

  Defaults to `20`. Ranges from `1` to `1000`.

  default: 20, minimum: 1, maximum: 1000

- `page: optional string`

  Opaque page cursor taken from the `next_page` field of a prior list response. The value starts with `page_`. Omit it to fetch the first page.

- `scope_id: optional string`

  Filter by scope ID. Only returns files associated with the specified scope (e.g., a session ID).
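
The query parameters above can be sent with curl's `--get` and `--data-urlencode` options. The following is a minimal sketch, assuming `ids[]` is serialized as one repeated `ids[]=<id>` pair per value (inferred from the parameter name). The function names are hypothetical, and the version and authentication headers are the ones from this page's first example.

```bash
# Hypothetical helper: look up specific files by ID.
# ids[] is mutually exclusive with page and limit, so neither is sent.
list_files_by_id() {
  local unique_count id
  local args=()
  unique_count=$(printf '%s\n' "$@" | sort -u | wc -l)
  if (( $# == 0 || unique_count > 100 )); then
    echo "expected between 1 and 100 unique IDs" >&2
    return 1
  fi
  # Assumption: one repeated ids[]=<id> pair per value.
  for id in "$@"; do
    args+=(--data-urlencode "ids[]=$id")
  done
  curl -sS --get https://api.anthropic.com/v1/files "${args[@]}" \
      -H 'anthropic-version: 2026-10-21' \
      -H "Authorization: Bearer $ANTHROPIC_API_KEY"
}

# Hypothetical helper: first page of files in one scope.
# $1 is the scope ID; $2 is the page size (20 if omitted, as in the API).
list_files_in_scope() {
  curl -sS --get https://api.anthropic.com/v1/files \
      --data-urlencode "scope_id=$1" \
      --data-urlencode "limit=${2:-20}" \
      -H 'anthropic-version: 2026-10-21' \
      -H "Authorization: Bearer $ANTHROPIC_API_KEY"
}

# Usage (SESSION_ID is a placeholder):
#   list_files_by_id file_011CNha8iCJcU1wXNR6q4V8w
#   list_files_in_scope "$SESSION_ID" 50
```

Because unresolved IDs are omitted without an error, a caller that needs every file should compare the returned `id` values with the ones it requested.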

## Headers

- `"anthropic-version": optional string`

  The version of the Claude API you want to use.

  See [API versioning](https://platform.claude.com/docs/en/api/versioning?sdk=http) for the versioning policy and version history.

- `"anthropic-beta": optional array of AnthropicBeta`

  Optional header that specifies one or more beta versions to use. Each entry is either an arbitrary string or one of the named values listed below.

  - `string`

  - `"computer-use-2024-10-22"`

  - `"computer-use-2025-01-24"`

  - `"output-128k-2025-02-19"`

  - `"mcp-client-2025-04-04"`

  - `"mcp-client-2025-11-20"`

  - `"dev-full-thinking-2025-05-14"`

  - `"interleaved-thinking-2025-05-14"`

  - `"code-execution-2025-05-22"`

  - `"context-1m-2025-08-07"`

  - `"context-management-2025-06-27"`

  - `"model-context-window-exceeded-2025-08-26"`

  - `"fast-mode-2026-02-01"`

  - `"output-300k-2026-03-24"`

  - `"user-profiles-2026-03-24"`

  - `"user-profiles-2026-08-18"`

  - `"user-profiles-2026-09-04"`

  - `"advisor-tool-2026-03-01"`

  - `"managed-agents-2026-04-01"`

  - `"dreaming-2026-04-21"`

  - `"thinking-token-count-2026-05-13"`

  - `"server-side-fallback-2026-06-01"`

  - `"server-side-fallback-2026-07-01"`

  - `"fallback-credit-2026-06-01"`

  - `"fallback-credit-2026-07-01"`

  - `"agent-memory-2026-07-22"`

  - `"mid-conversation-tool-changes-2026-07-01"`

  - `"compact-2026-01-12"`

  - `"computer-use-2025-11-24"`

  - `"mcp-tunnels-2026-06-22"`

  - `"structured-outputs-2025-11-13"`

  - `"task-budgets-2026-03-13"`

  - `"thinking-display-updates-2026-08-18"`

  - `"mid-conversation-output-config-2026-07-01"`

  - `"thinking-binding-controls-2026-08-01"`

  - `"mid-conversation-system-clear-at-2026-08-21"`

  - `"compact-2026-09-04"`

  - `"inline-tools-2026-09-15"`

  - `"mcp-client-2026-09-15"`

  - `"ce-plugins-2026-09-01"`

  - `"spend-limit-reads-2026-09-26"`

  - `"telemetry-destinations-2026-08-11"`

  - `"webhooks-2026-10-07"`

  - `"admin-user-sign-out-2026-10-08"`

  - `"message-threads-2026-08-12"`

  - `"analytics-usage-cost-2026-08-24"`

  - `"experimental-claude-tag-2026-10-21"`

  - `"admin-ip-allowlist-2026-10-22"`

  - `"ce-claude-code-managed-settings-2026-10-06"`

  - `"ce-connectors-2026-09-16"`

  - `"ce-project-tags-2026-10-09"`

  - `"efs-2026-10-01"`

  - `"google-managed-data-controls-2026-09-01"`

  - `"mcp-client-2026-11-21"`

  - `"platform-efs-attestation-2026-11-05"`

  - `"resumption-2026-10-08"`

  - `"thinking-display-titles-2026-12-01"`

  - `"user-profiles-billing-2026-10-01"`

- `"anthropic-workspace-id": optional string`

  Optional header to select the Workspace for this request. The value is a Workspace ID (for example, `wrkspc_011CZkZaBF1tNoB5wlCeusgy`).

  Only needed for credentials that can act on more than one Workspace. A credential that belongs to a specific Workspace may omit it; if sent, it must match that Workspace.
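
The optional headers can be added only when they have a value. This is a minimal sketch, assuming that several beta names are joined with commas in a single `anthropic-beta` header. The function name is hypothetical, and the beta names in the usage comment are picked from the list above purely for illustration.

```bash
# Hypothetical helper.
# $1 is a Workspace ID (empty string to omit the header); remaining args are beta names.
list_files_with_headers() {
  local workspace_id=$1 betas
  shift
  local headers=(
    -H 'anthropic-version: 2026-10-21'
    -H "Authorization: Bearer $ANTHROPIC_API_KEY"
  )
  # Only needed for credentials that can act on more than one Workspace.
  if [ -n "$workspace_id" ]; then
    headers+=(-H "anthropic-workspace-id: $workspace_id")
  fi
  # Assumption: multiple beta names are comma-separated in one header.
  if [ "$#" -gt 0 ]; then
    betas=$(IFS=,; printf '%s' "$*")
    headers+=(-H "anthropic-beta: $betas")
  fi
  curl -sS https://api.anthropic.com/v1/files "${headers[@]}"
}

# Usage:
#   list_files_with_headers wrkspc_011CZkZaBF1tNoB5wlCeusgy \
#       managed-agents-2026-04-01 code-execution-2025-05-22
```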

## Returns

- `data: array of BetaFileMetadata`

  List of file metadata objects.

  - `type: "file"`

    Object type.

    For files, this is always `"file"`.

  - `id: string`

    Unique object identifier.

    The format and length of IDs may change over time.

  - `created_at: string`

    RFC 3339 datetime string representing when the file was created.

    format: date-time

  - `filename: string`

    Original filename of the uploaded file.

    minLength: 1, maxLength: 500

  - `mime_type: string`

    MIME type of the file.

    minLength: 1, maxLength: 255

  - `size_bytes: number`

    Size of the file in bytes.

    minimum: 0

  - `downloadable: optional boolean`

    Whether the file can be downloaded.

    default: false

  - `expires_at: optional string or null`

    RFC 3339 datetime string representing when the file will expire and become unavailable for download. Null if the file does not expire. For files uploaded with `expires_in_seconds`, this is the upload time plus that value.

    format: date-time

  - `scope: optional BetaFileScope or null`

    The scope of this file, indicating the context in which it was created (e.g., a session).

    - `type: "session"`

      The type of scope. The only listed value is `"session"`.

    - `id: string`

      The ID of the scoping resource (e.g., the session ID).

- `next_page: optional string or null`

  Opaque cursor for the next page. Pass it as the `page` query parameter (`?page=`) to fetch that page. Null when there are no more results.
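
Walking the full list means feeding each `next_page` value back as `page` until it is null. A minimal sketch follows. The function name is hypothetical, and it extracts the cursor with `sed` on the assumption that the cursor contains no double quotes; a JSON parser is more robust where one is available.

```bash
# Hypothetical helper: print the response body of every page, in order.
list_all_files() {
  local cursor="" body
  while true; do
    # Request the largest allowed page size to minimize round trips.
    local args=(--data-urlencode "limit=1000")
    if [ -n "$cursor" ]; then
      args+=(--data-urlencode "page=$cursor")
    fi
    # --fail makes curl exit non-zero on HTTP errors, which stops the loop.
    body=$(curl -sS --fail --get https://api.anthropic.com/v1/files "${args[@]}" \
        -H 'anthropic-version: 2026-10-21' \
        -H "Authorization: Bearer $ANTHROPIC_API_KEY") || return 1
    printf '%s\n' "$body"
    # Assumption: the cursor has no quotes. A null or absent value yields no match.
    cursor=$(printf '%s\n' "$body" | sed -n 's/.*"next_page": *"\([^"]*\)".*/\1/p')
    [ -n "$cursor" ] || break
  done
}

# Usage:
#   list_all_files > pages.json
```

The cursor is passed back unchanged because it is opaque; its contents should not be parsed or constructed by the client.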

## Errors

Each code below is the value of `error.details.error_code` in the response body.

Like any method, this one can also return the general [HTTP errors](https://platform.claude.com/docs/en/api/errors?sdk=http).

- `claude_code_key_creator_not_member` (HTTP status 400)

  The API key belongs to the Claude Code workspace, and the user who created it is no longer a member of the organization or of that workspace.

- `cmek_key_disabled` (HTTP status 400)

  The workspace's customer-managed encryption key is disabled or revoked. Re-enable the key, then retry.

- `cmek_key_network_blocked` (HTTP status 400)

  The key management service's network access controls blocked the request to the workspace's customer-managed encryption key. The key itself may be healthy.

- `organization_on_hold` (HTTP status 400)

  Anthropic has disabled the organization for trust and safety reasons. An organization disabled for any other reason, such as billing, does not get this code. `appeal_url`, when present, is where the organization can appeal.
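
All four codes share HTTP status 400, so a client has to branch on `error_code` rather than on the status. The sketch below does this with a hypothetical function. It assumes `error_code` appears only once in the body, and apart from the `cmek_key_disabled` case, the suggested actions are inferences from the descriptions above rather than documented remedies.

```bash
# Hypothetical helper: read an error body on stdin and print a suggested next step.
explain_error() {
  local code
  # Assumption: "error_code" appears once, at error.details.error_code.
  code=$(sed -n 's/.*"error_code": *"\([^"]*\)".*/\1/p')
  case "$code" in
    claude_code_key_creator_not_member)
      # Inferred action.
      echo "use a key created by a current member" ;;
    cmek_key_disabled)
      echo "re-enable the encryption key, then retry" ;;
    cmek_key_network_blocked)
      # Inferred action; the key itself may be healthy.
      echo "check the key management service's network access controls" ;;
    organization_on_hold)
      # Inferred action.
      echo "see appeal_url, if present" ;;
    *)
      echo "not one of these codes; see the general HTTP errors" ;;
  esac
}

# Usage, given a saved error response:
#   explain_error < error.json
```

When capturing the response for this purpose, omit curl's `--fail` option, since it discards the body on HTTP errors.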

## Example

```bash
curl https://api.anthropic.com/v1/files \
    -H 'anthropic-version: 2026-10-21' \
    -H "Authorization: Bearer $ANTHROPIC_API_KEY"
```

### Response (200)

```json
{
  "data": [
    {
      "id": "file_011CNha8iCJcU1wXNR6q4V8w",
      "created_at": "2025-04-15T18:37:24.100435Z",
      "filename": "document.pdf",
      "mime_type": "application/pdf",
      "size_bytes": 102400,
      "type": "file",
      "downloadable": false,
      "expires_at": "2025-05-15T18:37:24.100435Z",
      "scope": {
        "id": "id",
        "type": "session"
      }
    }
  ],
  "next_page": "next_page"
}
```
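
A response like this one can be reduced to one row per file. This sketch assumes `jq` is installed and uses a hypothetical function name; it applies the documented default of `false` when `downloadable` is absent and prints `never` (an arbitrary label) when `expires_at` is null or absent.

```bash
# Hypothetical helper (assumes jq): read a list response on stdin and print
# id, filename, size_bytes, downloadable, and expiry as tab-separated columns.
summarize_files() {
  jq -r '.data[]
    | [ .id,
        .filename,
        (.size_bytes | tostring),
        ((.downloadable // false) | tostring),
        (.expires_at // "never") ]
    | @tsv'
}

# Usage, given a saved response:
#   summarize_files < response.json
```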

## Example (Claude Platform on AWS)

```bash
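# Signs the request with AWS SigV4 (--aws-sigv4 requires curl 7.75.0 or later).
# The x-amz-security-token header applies to temporary AWS credentials.
curl "https://aws-external-anthropic.$AWS_REGION.api.aws/v1/files" \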
    -H 'anthropic-version: 2026-10-21' \
    --aws-sigv4 "aws:amz:$AWS_REGION:aws-external-anthropic" \
    --user "$AWS_ACCESS_KEY_ID:$AWS_SECRET_ACCESS_KEY" \
    -H "x-amz-security-token: $AWS_SESSION_TOKEN" \
    -H "anthropic-workspace-id: $ANTHROPIC_AWS_WORKSPACE_ID"
```

## Example (Google Cloud, Anthropic managed)

```bash
# Authenticates with an Application Default Credentials access token from gcloud.
curl "https://claude.googleapis.com/v1/projects/$ANTHROPIC_GOOGLE_CLOUD_PROJECT/locations/global/workspaces/$ANTHROPIC_GOOGLE_CLOUD_WORKSPACE_ID/invoke/v1/files" \
    -H 'anthropic-version: 2026-10-21' \
    -H "Authorization: Bearer $(gcloud auth application-default print-access-token)"
```

## Example (Microsoft Foundry)

```bash
# Authenticates with the Foundry API key, sent in the api-key header.
curl "https://$ANTHROPIC_FOUNDRY_RESOURCE.services.ai.azure.com/anthropic/v1/files" \
    -H 'anthropic-version: 2026-10-21' \
    -H "api-key: $ANTHROPIC_FOUNDRY_API_KEY"
```