---
title: List Invites
url: https://platform.claude.com/docs/en/api/beta/organization/invites/list
---

# List Invites

**GET** `/v1/organizations/invites`

List the organization's Invites, optionally filtered by email, role, or status. Results are paginated with cursors.

## Query parameters

- `after_id: optional string`

  ID of the Invite to use as a pagination cursor. When provided, returns the page of results immediately after this Invite.

- `before_id: optional string`

  ID of the Invite to use as a pagination cursor. When provided, returns the page of results immediately before this Invite.

- `email: optional string`

  Filter by the email address the Invite was sent to. Matches the same way as the Users list's `email` filter (normalized, case-insensitive).

  format: email

- `limit: optional number`

  Number of items to return per page.

  Defaults to `20`. Ranges from `1` to `1000`.

  default: 20, minimum: 1, maximum: 1000

- `"roles[]": optional array of string`

  Filter to Invites whose `role` equals one of the supplied values. Repeatable; values are OR'ed together.

  Accepted values depend on the organization type: Console and API organizations accept `user`, `developer`, `billing`, `admin`, and `claude_code_user`; Claude Enterprise organizations accept `user`, `owner`, `primary_owner`, `membership_admin`, and `managed`.

- `"statuses[]": optional array of "accepted" or "expired" or "pending"`

  Filter by Invite status. Repeatable; values are OR'ed together. Omit to return `pending`, `accepted`, and `expired` Invites alike.

  - `"accepted"`

  - `"expired"`

  - `"pending"`
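
The repeatable filters are sent by repeating the parameter name once per value. A minimal sketch, assuming a hypothetical helper named `list_invites` and the URL and headers from this page's example request:

```bash
# Hypothetical helper (not part of the API): each argument is a name=value query parameter.
list_invites() {
  local param
  # Replace every argument with the pair: --data-urlencode name=value
  for param in "$@"; do
    set -- "$@" --data-urlencode "$param"
    shift
  done

  # -G appends the encoded data to the URL as a query string and sends a GET request.
  curl -sS -G https://api.anthropic.com/v1/organizations/invites \
      -H 'anthropic-version: 2026-10-21' \
      -H "Authorization: Bearer $ANTHROPIC_API_KEY" \
      "$@"
}
```

For example, `list_invites 'roles[]=admin' 'roles[]=developer' 'statuses[]=pending' limit=100` sends two role values, one status value, and a page size. Quoting the bracketed names keeps the shell from treating them as filename patterns, and `--data-urlencode` escapes characters such as `+` in an `email` value.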

## Headers

- `"anthropic-version": optional string`

  The version of the Claude API you want to use.

  Read more about [versioning and our version history](https://platform.claude.com/docs/en/api/versioning?sdk=http).
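
One way to keep the version consistent across a script is to set it in a single place. A minimal sketch, assuming a hypothetical `ANTHROPIC_VERSION` variable and `get_invites` helper, with the default taken from this page's example request:

```bash
# Hypothetical helper: sends ANTHROPIC_VERSION (an assumed variable name) if it is set
# and non-empty, otherwise the version used in this page's example request.
get_invites() {
  curl -sS https://api.anthropic.com/v1/organizations/invites \
      -H "anthropic-version: ${ANTHROPIC_VERSION:-2026-10-21}" \
      -H "Authorization: Bearer $ANTHROPIC_API_KEY"
}
```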

## Returns

- `data: array of BetaOrganizationInvite`

  - `type: "invite"`

    Object type.

    For Invites, this is always `"invite"`.

    default: invite

  - `id: string`

    ID of the Invite.

  - `accepted_at: string or null`

    RFC 3339 datetime string indicating when the Invite was accepted, or null if it has not been accepted.

    format: date-time

  - `created_by: BetaOrganizationInviteActor or null`

    Who sent the Invite: a User, a service account, an Admin API key, an API key, or Anthropic staff. Null if the sender isn't recorded.

    - `BetaOrganizationInviteUserActor object`

      - `type: "user_actor"`

        Actor type. Always `"user_actor"` for a User.

        default: user_actor

      - `user_id: string`

        ID of the User who sent the Invite.

    - `BetaOrganizationInviteServiceAccountActor object`

      - `type: "service_account_actor"`

        Actor type. Always `"service_account_actor"` for a service account.

        default: service_account_actor

      - `service_account_id: string`

        ID of the service account that sent the Invite.

    - `BetaOrganizationInviteAdminAPIKeyActor object`

      - `type: "admin_api_key_actor"`

        Actor type. Always `"admin_api_key_actor"` for an Admin API key.

        default: admin_api_key_actor

      - `admin_api_key_id: string`

        ID of the Admin API key that sent the Invite.

    - `BetaOrganizationInviteAPIActor object`

      - `type: "api_actor"`

        Actor type. Always `"api_actor"` for an API key.

        default: api_actor

      - `api_key_id: string`

        ID of the API key that sent the Invite.

    - `BetaOrganizationInviteAnthropicActor object`

      - `type: "anthropic_actor"`

        Actor type. Always `"anthropic_actor"` for Anthropic staff.

        default: anthropic_actor

      - `email_address: unknown or null`

        Always null. Anthropic staff aren't named.

  - `email: string`

    Email of the User being invited.

  - `expires_at: string`

    RFC 3339 datetime string indicating when the Invite expires.

    format: date-time

  - `invited_at: string`

    RFC 3339 datetime string indicating when the Invite was created.

    format: date-time

  - `rbac_group_ids: array of string`

    RBAC group IDs recorded on the Invite (Claude Enterprise organizations), to be assigned to the User when the Invite is accepted. `[]` when none.

  - `role: BetaOrganizationRole`

    Organization role of the User being invited.

    - `"admin"`

    - `"billing"`

    - `"claude_code_user"`

    - `"developer"`

    - `"managed"`

    - `"membership_admin"`

    - `"owner"`

    - `"primary_owner"`

    - `"user"`

  - `status: "accepted" or "deleted" or "expired" or "pending"`

    Status of the Invite.

    - `"accepted"`

    - `"deleted"`

    - `"expired"`

    - `"pending"`

- `first_id: string or null`

  First ID in the `data` list. Pass it as `before_id` to fetch the previous page.

- `has_more: boolean`

  Indicates whether there are more results in the requested page direction.

- `last_id: string or null`

  Last ID in the `data` list. Pass it as `after_id` to fetch the next page.
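
Together, `has_more` and `last_id` are enough to walk every page forward. A minimal sketch, assuming `jq` is installed and using a hypothetical helper named `list_all_invites`:

```bash
# Hypothetical helper (requires jq): prints every Invite as one JSON object per line.
list_all_invites() {
  local after_id="" page has_more
  while :; do
    # Request the maximum page size, and add the cursor after the first page.
    set -- --data-urlencode 'limit=1000'
    if [ -n "$after_id" ]; then
      set -- "$@" --data-urlencode "after_id=$after_id"
    fi

    # --fail makes curl exit non-zero on an HTTP error status, which ends the function.
    page=$(curl -sS --fail -G https://api.anthropic.com/v1/organizations/invites \
        -H 'anthropic-version: 2026-10-21' \
        -H "Authorization: Bearer $ANTHROPIC_API_KEY" \
        "$@") || return 1

    printf '%s\n' "$page" | jq -c '.data[]'

    has_more=$(printf '%s\n' "$page" | jq -r '.has_more')
    # "// empty" turns a null last_id into an empty string.
    after_id=$(printf '%s\n' "$page" | jq -r '.last_id // empty')

    # Stop when there are no more results or no cursor to continue from.
    if [ "$has_more" != true ] || [ -z "$after_id" ]; then
      break
    fi
  done
}
```

To page backward from a known Invite, the same loop would send `before_id` and read the next cursor from `first_id`.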

## Example

```bash
curl https://api.anthropic.com/v1/organizations/invites \
    -H 'anthropic-version: 2026-10-21' \
    -H "Authorization: Bearer $ANTHROPIC_API_KEY"
```

### Response (200)

```json
{
  "data": [
    {
      "id": "invite_015gWxCN9Hfg2QhZwTK7Mdeu",
      "accepted_at": "2019-12-27T18:11:19.117Z",
      "created_by": {
        "type": "user_actor",
        "user_id": "user_01WxYzAbCdEfGhJkMnPqRsTu"
      },
      "email": "user@example.com",
      "expires_at": "2024-11-20T23:58:27.427722Z",
      "invited_at": "2024-10-30T23:58:27.427722Z",
      "rbac_group_ids": [
        "string"
      ],
      "role": "admin",
      "status": "pending",
      "type": "invite"
    }
  ],
  "first_id": "first_id",
  "has_more": true,
  "last_id": "last_id"
}
```
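
The field that identifies the sender depends on `created_by.type`, so a client needs to branch on it. A minimal sketch, assuming `jq` is installed; the helper name `summarize_invites` and the labels `anthropic` and `unknown` are illustrative:

```bash
# Hypothetical helper (requires jq): reads a response on stdin and prints
# email, role, status, and sender as tab-separated columns, one Invite per line.
summarize_invites() {
  jq -r '
    .data[]
    | [ .email, .role, .status,
        ( .created_by
          | if   .type == "user_actor"            then .user_id
            elif .type == "service_account_actor" then .service_account_id
            elif .type == "admin_api_key_actor"   then .admin_api_key_id
            elif .type == "api_actor"             then .api_key_id
            elif .type == "anthropic_actor"       then "anthropic"
            else "unknown"
            end ) ]
    | @tsv'
}
```

Pipe a response body into `summarize_invites` to use it. The final branch covers a null `created_by` (in `jq`, `.type` on null yields null) as well as any unrecognized actor type.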