---
title: List Memories (Amazon Bedrock)
url: https://platform.claude.com/docs/en/api/beta/bedrock/memory_stores/memories/list
---

# List Memories (Amazon Bedrock)

**GET** `/anthropic/v1/memory_stores/{memory_store_id}/memories`

Lists the memories in a memory store, one page at a time.

## Path parameters

- `memory_store_id: string`

  The ID of the memory store to list memories from (`memstore_...`).

## Query parameters

- `depth: optional number`

  How far below `path_prefix` to list. Defaults to `0`, which lists every memory below the prefix.

  Pass `1` to list only the direct children. Deeper memories are then grouped into `memory_prefix` items.

  format: int32, maximum: 1

- `limit: optional number`

  The maximum number of items to return per page, from 1 to 100. Defaults to 20.

  With `view=full`, a page holds at most 20 items. `memory` and `memory_prefix` items both count toward the limit.

  format: int32

- `page: optional string`

  The `next_page` value from a previous response, to get the next page. Omit it to get the first page.

- `path_prefix: optional string`

  Return only memories whose path starts with this prefix, such as `/notes/`. This value appears in request URLs. Do not include secrets or personally identifiable information.

  Omit it to list the whole store. The prefix must end with `/` and matches whole segments, so `/notes/` matches `/notes/todo.md` but not `/notes-archive/todo.md`.

- `view: optional BetaManagedAgentsMemoryView`

  Whether each memory in the response includes `content`. Defaults to `basic`, which sets it to `null`.

  With `full`, a page holds at most 20 items.

  - `"basic"`

    Return the object with `content` set to `null`. The `content_size_bytes` and `content_sha256` fields remain populated, so sync clients can diff without fetching content.

  - `"full"`

    Return the object with `content` populated. On list endpoints, `view=full` caps `limit` at 20.
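The interaction between `path_prefix` and `depth` can be sketched locally. This is a minimal illustration of the rules described above, not the server's implementation. The `list_paths` helper and the sample paths are hypothetical, and the sorted output is an assumption made for readability, since the API returns items in a server-defined order.

```bash
# Hypothetical helper: mimics the documented rules locally, without calling the API.
# Reads memory paths on stdin, one per line. Arguments: path_prefix, depth.
list_paths() {
  local prefix="${1:-/}" depth="${2:-0}" path rest
  while IFS= read -r path; do
    # The trailing "/" on the prefix makes this a whole-segment match.
    case "$path" in
      "$prefix"*) ;;
      *) continue ;;
    esac
    rest=${path#"$prefix"}
    case "$depth:$rest" in
      # depth=1 and the remainder still contains "/": roll up to the first segment.
      1:*/*) echo "memory_prefix $prefix${rest%%/*}/" ;;
      *) echo "memory $path" ;;
    esac
  done | LC_ALL=C sort -u  # Assumption: sorted only to deduplicate and stabilize output.
}

# Hypothetical sample paths.
printf '%s\n' /notes/todo.md /notes/2026/a.md /notes/2026/b.md /notes-archive/todo.md |
  list_paths /notes/ 1
# memory /notes/todo.md
# memory_prefix /notes/2026/
```

Both memories under `/notes/2026/` collapse into a single `memory_prefix` item, and `/notes-archive/todo.md` is excluded.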

## Headers

- `"anthropic-version": optional string`

  The version of the Claude API you want to use.

  Read more about [versioning and our version history](https://platform.claude.com/docs/en/api/versioning?sdk=http).

- `"anthropic-beta": optional array of AnthropicBeta`

  This endpoint is in beta, so requests must include `managed-agents-2026-04-01` in this header even though the header is listed as optional.

  - `string`

  - `"computer-use-2024-10-22"`

  - `"computer-use-2025-01-24"`

  - `"output-128k-2025-02-19"`

  - `"mcp-client-2025-04-04"`

  - `"mcp-client-2025-11-20"`

  - `"dev-full-thinking-2025-05-14"`

  - `"interleaved-thinking-2025-05-14"`

  - `"code-execution-2025-05-22"`

  - `"context-1m-2025-08-07"`

  - `"context-management-2025-06-27"`

  - `"model-context-window-exceeded-2025-08-26"`

  - `"fast-mode-2026-02-01"`

  - `"output-300k-2026-03-24"`

  - `"user-profiles-2026-03-24"`

  - `"user-profiles-2026-08-18"`

  - `"user-profiles-2026-09-04"`

  - `"advisor-tool-2026-03-01"`

  - `"managed-agents-2026-04-01"`

  - `"dreaming-2026-04-21"`

  - `"thinking-token-count-2026-05-13"`

  - `"server-side-fallback-2026-06-01"`

  - `"server-side-fallback-2026-07-01"`

  - `"fallback-credit-2026-06-01"`

  - `"fallback-credit-2026-07-01"`

  - `"agent-memory-2026-07-22"`

  - `"mid-conversation-tool-changes-2026-07-01"`

  - `"compact-2026-01-12"`

  - `"computer-use-2025-11-24"`

  - `"mcp-tunnels-2026-06-22"`

  - `"structured-outputs-2025-11-13"`

  - `"task-budgets-2026-03-13"`

  - `"thinking-display-updates-2026-08-18"`

  - `"mid-conversation-output-config-2026-07-01"`

  - `"thinking-binding-controls-2026-08-01"`

  - `"mid-conversation-system-clear-at-2026-08-21"`

  - `"compact-2026-09-04"`

  - `"inline-tools-2026-09-15"`

  - `"mcp-client-2026-09-15"`

  - `"ce-plugins-2026-09-01"`

  - `"spend-limit-reads-2026-09-26"`

  - `"telemetry-destinations-2026-08-11"`

  - `"webhooks-2026-10-07"`

  - `"admin-user-sign-out-2026-10-08"`

  - `"message-threads-2026-08-12"`

  - `"analytics-usage-cost-2026-08-24"`

  - `"experimental-claude-tag-2026-10-21"`

  - `"admin-ip-allowlist-2026-10-22"`

  - `"ce-claude-code-managed-settings-2026-10-06"`

  - `"ce-connectors-2026-09-16"`

  - `"ce-project-tags-2026-10-09"`

  - `"efs-2026-10-01"`

  - `"google-managed-data-controls-2026-09-01"`

  - `"mcp-client-2026-11-21"`

  - `"platform-efs-attestation-2026-11-05"`

  - `"resumption-2026-10-08"`

  - `"thinking-display-titles-2026-12-01"`

  - `"user-profiles-billing-2026-10-01"`

## Returns

- `data: optional array of BetaManagedAgentsMemoryListItem`

  One page of results. Each item is either a `memory` object or, when `depth` is `1`, a `memory_prefix` rollup marker. Items are returned in a stable, server-defined order.

  - `BetaManagedAgentsMemory object`

    A text document at a path inside a memory store.

    `content` is `null` when the response uses `view=basic`. `content_size_bytes` and `content_sha256` are always set, so you can detect changes without fetching the content. To retrieve, update, or delete a memory, pass its ID, which stays the same when its path changes.

    See the [memory guide](https://platform.claude.com/docs/en/managed-agents/memory?sdk=http#view-and-edit-memories) to learn more about working with memories.

    - `type: "memory"`

    - `id: string`

      The unique ID of the memory (`mem_...`). It stays the same when the memory's path changes.

      To retrieve, update, or delete the memory, pass this ID.

    - `content_sha256: string`

      Lowercase hex SHA-256 digest of the UTF-8 `content` bytes (64 characters). The server applies no normalization, so clients can compute the same hash locally and use it for staleness checks or as the value of a `content_sha256` precondition on update. Always populated, regardless of `view`.

    - `content_size_bytes: number`

      The size of the memory's `content` in UTF-8 bytes. It is set regardless of `view`.

      format: int32

    - `created_at: string`

      When this memory was created, in RFC 3339 format.

      format: date-time

    - `memory_store_id: string`

      The ID of the memory store this memory belongs to (`memstore_...`).

    - `memory_version_id: string`

      The ID of the memory version that holds the memory's current content (`memver_...`).

      Memory versions don't have a flag that marks the latest one. Compare their IDs with this field instead.

      See the [memory guide](https://platform.claude.com/docs/en/managed-agents/memory?sdk=http#audit-memory-changes) to learn more about memory versions.

    - `path: string`

      Hierarchical path of the memory within the store, e.g. `/projects/foo/notes.md`. Always starts with `/`. Paths are case-sensitive and unique within a store. Maximum 1,024 bytes.

    - `updated_at: string`

      When the memory was last changed, in RFC 3339 format.

      To find out who made the change, look at `created_by` on the memory version that `memory_version_id` references.

      format: date-time

    - `content: optional string or null`

      The memory's UTF-8 text content, or `null` when the response uses `view=basic`.

      The maximum size is 100 kB (102,400 bytes).

  - `BetaManagedAgentsMemoryPrefix object`

    A directory marker that [List Memories](https://platform.claude.com/docs/en/api/beta/memory_stores/memories/list?sdk=http) returns instead of the memories below the requested `depth`.

    It stands for one or more memories whose paths start with `path`. It isn't a stored object and doesn't have an ID. Each marker counts toward the page `limit`.

    - `type: "memory_prefix"`

    - `path: string`

      The rolled-up path prefix, including a trailing `/` (e.g. `/projects/foo/`). Pass this value as `path_prefix` on a subsequent list call to drill into the directory.

- `next_page: optional string or null`

  The value to pass as `page` to get the next page, or `null` if there are no more results.
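Because `content_sha256` is populated even with `view=basic`, a client can check whether a local copy is stale without fetching content. The following is a minimal sketch, assuming the local copy is a file holding the exact UTF-8 bytes of the memory and that `sha256sum` (GNU coreutils) is available. The `is_stale` helper and the sample content are hypothetical.

```bash
# Hypothetical helper: succeeds when the file's hash differs from content_sha256.
# Assumption: the file holds the memory's exact UTF-8 bytes.
is_stale() {
  local file="$1" remote_sha="$2" local_sha
  # sha256sum prints the lowercase hex digest first; keep only that field.
  local_sha=$(sha256sum < "$file" | cut -d ' ' -f 1)
  [ "$local_sha" != "$remote_sha" ]
}

# Hypothetical sample: printf writes "abc" with no trailing newline.
tmp=$(mktemp)
printf 'abc' > "$tmp"
if is_stale "$tmp" ba7816bf8f01cfea414140de5dae2223b00361a396177a9cb410ff61f20015ad; then
  echo "stale"
else
  echo "up to date"  # This branch runs: the digests match.
fi
rm -f "$tmp"
```

Since the server applies no normalization, even an added trailing newline or a change in line endings produces a different digest.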

## Example

```bash
curl "https://bedrock.$AWS_REGION.amazonaws.com/anthropic/v1/memory_stores/$MEMORY_STORE_ID/memories" \
    -H 'anthropic-version: 2026-10-21' \
    -H 'anthropic-beta: managed-agents-2026-04-01' \
    --aws-sigv4 "aws:amz:$AWS_REGION:bedrock" \
    --user "$AWS_ACCESS_KEY_ID:$AWS_SECRET_ACCESS_KEY" \
    -H "x-amz-security-token: $AWS_SESSION_TOKEN"
```
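To list one directory level at a time, the same request can carry `depth` and `path_prefix`. This is a minimal sketch that reuses the URL, headers, and environment variables from the example above. The `list_directory` helper name and its local trailing-slash check are assumptions added for illustration.

```bash
# Hypothetical helper: lists the direct children of a prefix.
# Arguments: memory store ID, path prefix.
list_directory() {
  local store_id="$1" prefix="$2"
  # Assumption: reject a prefix without a trailing "/" before sending the request.
  case "$prefix" in
    */) ;;
    *) echo "path_prefix must end with /" >&2; return 1 ;;
  esac
  # -G sends the --data-urlencode values as URL-encoded query parameters.
  curl -G "https://bedrock.$AWS_REGION.amazonaws.com/anthropic/v1/memory_stores/$store_id/memories" \
      --data-urlencode 'depth=1' \
      --data-urlencode "path_prefix=$prefix" \
      -H 'anthropic-version: 2026-10-21' \
      -H 'anthropic-beta: managed-agents-2026-04-01' \
      --aws-sigv4 "aws:amz:$AWS_REGION:bedrock" \
      --user "$AWS_ACCESS_KEY_ID:$AWS_SECRET_ACCESS_KEY" \
      -H "x-amz-security-token: $AWS_SESSION_TOKEN"
}
```

For example, call `list_directory "$MEMORY_STORE_ID" /projects/`, then pass the `path` of any returned `memory_prefix` item (such as `/projects/foo/`) as the next prefix to drill down.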

### Response (200)

```json
{
  "data": [
    {
      "id": "mem_011CZkZ9X2dpNyB6YbtxvB6e",
      "content_sha256": "ba7936d94c84d948a2232088f78228f175df6a8353b2d5bc9228eee5794a0024",
      "content_size_bytes": 28,
      "created_at": "2026-03-15T10:00:00Z",
      "memory_store_id": "memstore_01Wf3kQ8tZxB2mVr7HcJ4aNd",
      "memory_version_id": "memver_011CZkZBJq5dWxk9fVLNcPht",
      "path": "/preferences/formatting.md",
      "type": "memory",
      "updated_at": "2026-03-15T10:00:00Z",
      "content": null
    }
  ],
  "next_page": "page_MjAyNS0wNS0xNFQwMDowMDowMFo="
}
```
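A non-null `next_page`, as in this response, means more results are available. One way to walk every page is sketched below, reusing the request from the example. The `fetch_page` and `list_all_pages` helpers are hypothetical, and extracting the token with `sed` assumes the key and its value appear on the same line of the response.

```bash
# Hypothetical helper: fetches one page. An empty argument requests the first page.
fetch_page() {
  # -f makes curl fail on HTTP errors; page is sent only when a token is given.
  curl -fsS -G "https://bedrock.$AWS_REGION.amazonaws.com/anthropic/v1/memory_stores/$MEMORY_STORE_ID/memories" \
      ${1:+--data-urlencode "page=$1"} \
      -H 'anthropic-version: 2026-10-21' \
      -H 'anthropic-beta: managed-agents-2026-04-01' \
      --aws-sigv4 "aws:amz:$AWS_REGION:bedrock" \
      --user "$AWS_ACCESS_KEY_ID:$AWS_SECRET_ACCESS_KEY" \
      -H "x-amz-security-token: $AWS_SESSION_TOKEN"
}

# Hypothetical helper: prints each page's JSON body until next_page is null or absent.
list_all_pages() {
  local page="" body
  while :; do
    body=$(fetch_page "$page") || return 1
    printf '%s\n' "$body"
    # Assumption: "next_page" and its value share a line. A null value yields no match.
    page=$(printf '%s\n' "$body" | sed -n 's/.*"next_page": *"\([^"]*\)".*/\1/p')
    [ -n "$page" ] || break
  done
}
```

The token is passed back unchanged through `--data-urlencode`, which escapes characters such as the trailing `=` in the sample value. A JSON parser such as `jq` is a sturdier choice than `sed` where it is available.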