---
title: List Memories
url: https://platform.claude.com/docs/en/api/beta/memory_stores/memories/list
---

# List Memories

See the [Amazon Bedrock version](/docs/en/api/http/beta/bedrock/memory_stores/memories/list.md) of this page.

**GET** `/v1/memory_stores/{memory_store_id}/memories`

Lists the memories in a memory store, one page at a time.

## Path parameters

- `memory_store_id: string`

  The ID of the memory store to list memories from (`memstore_...`).

## Query parameters

- `depth: optional number`

  How far below `path_prefix` to list. Defaults to `0`, which lists every memory below the prefix.

  Pass `1` to list only the direct children. Deeper memories are then grouped into `memory_prefix` items.

  format: int32, maximum: 1

- `limit: optional number`

  The maximum number of items to return per page, from 1 to 100. Defaults to 20.

  With `view=full`, a page holds at most 20 items. `memory` and `memory_prefix` items both count toward the limit.

  format: int32

- `page: optional string`

  The `next_page` value from a previous response, to get the next page. Omit it to get the first page.

- `path_prefix: optional string`

  Return only memories whose path starts with this prefix, such as `/notes/`. This value appears in request URLs. Do not include secrets or personally identifiable information.

  Omit it to list the whole store. The prefix must end with `/` and matches whole segments, so `/notes/` matches `/notes/todo.md` but not `/notes-archive/todo.md`.

- `view: optional BetaManagedAgentsMemoryView`

  Whether each memory in the response includes `content`. Defaults to `basic`, which sets it to `null`.

  With `full`, a page holds at most 20 items.

  - `"basic"`

    Return the object with `content` set to `null`. The `content_size_bytes` and `content_sha256` fields remain populated, so sync clients can diff without fetching content.

  - `"full"`

    Return the object with `content` populated. On list endpoints, `view=full` caps `limit` at 20.
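
The interaction between `path_prefix` and `depth` is easier to see on concrete paths. The following is a minimal local sketch of the rules described above, not the server's implementation. The `list_local` function and the sample paths other than `/notes/todo.md` and `/notes-archive/todo.md` are hypothetical, and the sorted output is an assumption made for readability, since the server defines its own order.

```bash
# Hypothetical helper: models path_prefix and depth on paths read from stdin.
# Usage: list_local <path_prefix ending in /> <depth: 0 or 1>
list_local() {
  local prefix="$1" depth="$2" path rest
  while IFS= read -r path; do
    # The trailing / in the prefix is what limits matches to whole segments.
    case "$path" in
      "$prefix"*) ;;
      *) continue ;;
    esac
    rest="${path#"$prefix"}"
    if [ "$depth" -eq 1 ] && [ "$rest" != "${rest%%/*}" ]; then
      # The path is deeper than a direct child: emit its directory marker.
      printf 'memory_prefix %s%s/\n' "$prefix" "${rest%%/*}"
    else
      printf 'memory %s\n' "$path"
    fi
  done | LC_ALL=C sort -u # Collapses repeated markers; this order is an assumption.
}

# Hypothetical sample paths.
printf '%s\n' /notes/todo.md /notes/2026/q1.md /notes/2026/q2.md /notes-archive/todo.md |
  list_local /notes/ 1
# memory /notes/todo.md
# memory_prefix /notes/2026/
```

With a depth of `0`, the same input yields three `memory` items and no markers. `/notes-archive/todo.md` is excluded in both cases.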

## Headers

- `"anthropic-version": optional string`

  The version of the Claude API you want to use.

  Read more about [versioning and our version history](https://platform.claude.com/docs/en/api/versioning?sdk=http).

- `"anthropic-beta": optional array of AnthropicBeta`

  Although this header is marked optional, this endpoint is in beta, so requests must send `agent-memory-2026-07-22` or `managed-agents-2026-04-01` in it.

  - `string`

  - `"computer-use-2024-10-22"`

  - `"computer-use-2025-01-24"`

  - `"output-128k-2025-02-19"`

  - `"mcp-client-2025-04-04"`

  - `"mcp-client-2025-11-20"`

  - `"dev-full-thinking-2025-05-14"`

  - `"interleaved-thinking-2025-05-14"`

  - `"code-execution-2025-05-22"`

  - `"context-1m-2025-08-07"`

  - `"context-management-2025-06-27"`

  - `"model-context-window-exceeded-2025-08-26"`

  - `"fast-mode-2026-02-01"`

  - `"output-300k-2026-03-24"`

  - `"user-profiles-2026-03-24"`

  - `"user-profiles-2026-08-18"`

  - `"user-profiles-2026-09-04"`

  - `"advisor-tool-2026-03-01"`

  - `"managed-agents-2026-04-01"`

  - `"dreaming-2026-04-21"`

  - `"thinking-token-count-2026-05-13"`

  - `"server-side-fallback-2026-06-01"`

  - `"server-side-fallback-2026-07-01"`

  - `"fallback-credit-2026-06-01"`

  - `"fallback-credit-2026-07-01"`

  - `"agent-memory-2026-07-22"`

  - `"mid-conversation-tool-changes-2026-07-01"`

  - `"compact-2026-01-12"`

  - `"computer-use-2025-11-24"`

  - `"mcp-tunnels-2026-06-22"`

  - `"structured-outputs-2025-11-13"`

  - `"task-budgets-2026-03-13"`

  - `"thinking-display-updates-2026-08-18"`

  - `"mid-conversation-output-config-2026-07-01"`

  - `"thinking-binding-controls-2026-08-01"`

  - `"mid-conversation-system-clear-at-2026-08-21"`

  - `"compact-2026-09-04"`

  - `"inline-tools-2026-09-15"`

  - `"mcp-client-2026-09-15"`

  - `"ce-plugins-2026-09-01"`

  - `"spend-limit-reads-2026-09-26"`

  - `"telemetry-destinations-2026-08-11"`

  - `"webhooks-2026-10-07"`

  - `"admin-user-sign-out-2026-10-08"`

  - `"message-threads-2026-08-12"`

  - `"analytics-usage-cost-2026-08-24"`

  - `"experimental-claude-tag-2026-10-21"`

  - `"admin-ip-allowlist-2026-10-22"`

  - `"ce-claude-code-managed-settings-2026-10-06"`

  - `"ce-connectors-2026-09-16"`

  - `"ce-project-tags-2026-10-09"`

  - `"efs-2026-10-01"`

  - `"google-managed-data-controls-2026-09-01"`

  - `"mcp-client-2026-11-21"`

  - `"platform-efs-attestation-2026-11-05"`

  - `"resumption-2026-10-08"`

  - `"thinking-display-titles-2026-12-01"`

  - `"user-profiles-billing-2026-10-01"`

- `"anthropic-workspace-id": optional string`

  Selects the Workspace for this request. The value is a Workspace ID (for example, `wrkspc_011CZkZaBF1tNoB5wlCeusgy`).

  Only needed for credentials that can act on more than one Workspace. A credential that belongs to a specific Workspace may omit it; if sent, it must match that Workspace.
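
One way to apply these header rules is a small wrapper that always sends the beta header and adds the Workspace header only when one is configured. This is a minimal sketch: the `list_memories` function and the `ANTHROPIC_WORKSPACE_ID` variable are hypothetical names, while the URL, version, beta value, and authorization header come from the example request on this page.

```bash
# Hypothetical wrapper. Usage: list_memories <memory_store_id> [extra curl arguments...]
list_memories() {
  local store_id="$1"
  shift
  # ANTHROPIC_WORKSPACE_ID is an assumed variable name. Leave it unset for a
  # credential that belongs to a single Workspace.
  if [ -n "${ANTHROPIC_WORKSPACE_ID:-}" ]; then
    set -- "$@" -H "anthropic-workspace-id: $ANTHROPIC_WORKSPACE_ID"
  fi
  # --get makes curl append any --data-urlencode values to the URL as a query string.
  curl --fail --silent --show-error --get \
    "https://api.anthropic.com/v1/memory_stores/$store_id/memories" \
    -H 'anthropic-version: 2026-10-21' \
    -H 'anthropic-beta: agent-memory-2026-07-22' \
    -H "Authorization: Bearer $ANTHROPIC_API_KEY" \
    "$@"
}
```

For example, `list_memories "$MEMORY_STORE_ID" --data-urlencode 'path_prefix=/notes/' --data-urlencode 'depth=1'` requests only the direct children of `/notes/`.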

## Returns

- `data: optional array of BetaManagedAgentsMemoryListItem`

  One page of results. Each item is either a `memory` object or, when `depth` is `1`, a `memory_prefix` rollup marker. Items are returned in a stable, server-defined order.

  - `BetaManagedAgentsMemory object`

    A text document at a path inside a memory store.

    `content` is `null` when the response uses `view=basic`. `content_size_bytes` and `content_sha256` are always set, so you can detect changes without fetching the content. To retrieve, update, or delete a memory, pass its ID, which stays the same when its path changes.

    See the [memory guide](https://platform.claude.com/docs/en/managed-agents/memory?sdk=http#view-and-edit-memories) to learn more about working with memories.

    - `type: "memory"`

    - `id: string`

      The unique ID of the memory (`mem_...`). It stays the same when the memory's path changes.

      To retrieve, update, or delete the memory, pass this ID.

    - `content_sha256: string`

      Lowercase hex SHA-256 digest (64 characters) of the UTF-8 `content` bytes. The server applies no normalization, so clients can compute the same hash locally, either to check for staleness or to send as a `content_sha256` precondition on update. Always populated, regardless of `view`.

    - `content_size_bytes: number`

      The size of the memory's `content` in UTF-8 bytes. It is set regardless of `view`.

      format: int32

    - `created_at: string`

      When this memory was created, in RFC 3339 format.

      format: date-time

    - `memory_store_id: string`

      The ID of the memory store this memory belongs to (`memstore_...`).

    - `memory_version_id: string`

      The ID of the memory version that holds the memory's current content (`memver_...`).

      Memory versions don't have a flag that marks the latest one. To identify the current version, compare each version's ID with this field.

      See the [memory guide](https://platform.claude.com/docs/en/managed-agents/memory?sdk=http#audit-memory-changes) to learn more about memory versions.

    - `path: string`

      Hierarchical path of the memory within the store, e.g. `/projects/foo/notes.md`. Always starts with `/`. Paths are case-sensitive and unique within a store. Maximum 1,024 bytes.

    - `updated_at: string`

      When the memory was last changed, in RFC 3339 format.

      To find out who made the change, look at `created_by` on the memory version that `memory_version_id` references.

      format: date-time

    - `content: optional string or null`

      The memory's UTF-8 text content, or `null` when the response uses `view=basic`.

      The maximum size is 100 kB (102,400 bytes).

  - `BetaManagedAgentsMemoryPrefix object`

    A directory marker that [List Memories](https://platform.claude.com/docs/en/api/beta/memory_stores/memories/list?sdk=http) returns in place of memories nested deeper than the requested `depth`.

    It stands for one or more memories whose paths start with `path`. It isn't a stored object and doesn't have an ID. Each marker counts toward the page `limit`.

    - `type: "memory_prefix"`

    - `path: string`

      The rolled-up path prefix, including a trailing `/` (e.g. `/projects/foo/`). Pass this value as `path_prefix` on a subsequent list call to drill into the directory.

- `next_page: optional string or null`

  The value to pass as `page` to get the next page, or `null` if there are no more results.
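
Reading a whole store means repeating the request with each `next_page` value until it is `null`. The loop below is a minimal sketch, assuming `jq` is installed. The `list_all_items` function is a hypothetical name, and the headers match the example request on this page.

```bash
# Hypothetical helper: prints "<type> <path>" for every item in a memory store.
# Assumes jq is available to parse the JSON responses.
list_all_items() {
  local store_id="$1" page="" body
  while :; do
    # Omit the page parameter on the first request.
    if [ -n "$page" ]; then
      set -- --data-urlencode "page=$page"
    else
      set --
    fi
    body=$(curl --fail --silent --show-error --get \
      "https://api.anthropic.com/v1/memory_stores/$store_id/memories" \
      -H 'anthropic-version: 2026-10-21' \
      -H 'anthropic-beta: agent-memory-2026-07-22' \
      -H "Authorization: Bearer $ANTHROPIC_API_KEY" \
      --data-urlencode 'limit=100' \
      "$@") || return 1
    # data is optional, so fall back to an empty array.
    printf '%s\n' "$body" | jq -r '(.data // [])[] | "\(.type) \(.path)"'
    # A null or missing next_page becomes an empty string, which ends the loop.
    page=$(printf '%s\n' "$body" | jq -r '.next_page // empty')
    [ -n "$page" ] || break
  done
}
```

Call it as `list_all_items "$MEMORY_STORE_ID"`. The `page` value is URL-encoded because it can contain characters such as `=`, as the `next_page` value in the example response does.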

## Example

```bash
# Fetch the first page of the whole store (defaults: depth=0, limit=20, view=basic).
curl "https://api.anthropic.com/v1/memory_stores/$MEMORY_STORE_ID/memories" \
    -H 'anthropic-version: 2026-10-21' \
    -H 'anthropic-beta: agent-memory-2026-07-22' \
    -H "Authorization: Bearer $ANTHROPIC_API_KEY"
```

### Response (200)

```json
{
  "data": [
    {
      "id": "mem_011CZkZ9X2dpNyB6YbtxvB6e",
      "content_sha256": "ba7936d94c84d948a2232088f78228f175df6a8353b2d5bc9228eee5794a0024",
      "content_size_bytes": 28,
      "created_at": "2026-03-15T10:00:00Z",
      "memory_store_id": "memstore_01Wf3kQ8tZxB2mVr7HcJ4aNd",
      "memory_version_id": "memver_011CZkZBJq5dWxk9fVLNcPht",
      "path": "/preferences/formatting.md",
      "type": "memory",
      "updated_at": "2026-03-15T10:00:00Z",
      "content": null
    }
  ],
  "next_page": "page_MjAyNS0wNS0xNFQwMDowMDowMFo="
}
```
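
Even with `content` set to `null`, the `content_size_bytes` and `content_sha256` fields are enough to tell whether a local copy differs from the stored memory. The check below is a minimal sketch, assuming the GNU `sha256sum` tool is available (on macOS, `shasum -a 256` can replace it). The `differs_from_remote` function and the sample content `abc` are hypothetical.

```bash
# Hypothetical helper: succeeds when the local file differs from the listed memory.
# Usage: differs_from_remote <file> <content_size_bytes> <content_sha256>
differs_from_remote() {
  local file="$1" remote_size="$2" remote_sha="$3" size sha
  # A size mismatch already proves a difference, so hashing can be skipped.
  size=$(wc -c < "$file")
  [ "$size" -eq "$remote_size" ] || return 0
  # Hash the raw bytes, because the server applies no normalization.
  sha=$(sha256sum < "$file" | cut -d ' ' -f 1)
  [ "$sha" != "$remote_sha" ]
}

# Hypothetical sample: 3 bytes, compared with the SHA-256 digest of "abc".
sample_file=$(mktemp)
printf 'abc' > "$sample_file"
if differs_from_remote "$sample_file" 3 ba7816bf8f01cfea414140de5dae2223b00361a396177a9cb410ff61f20015ad; then
  echo 'changed'
else
  echo 'unchanged'
fi
# unchanged
rm -f "$sample_file"
```

Because the comparison is byte for byte, an extra trailing newline or a change in line endings counts as a difference.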

## Example (Claude Platform on AWS)

```bash
# Sign the request with AWS Signature Version 4 (--aws-sigv4 requires curl 7.75.0 or later).
curl "https://aws-external-anthropic.$AWS_REGION.api.aws/v1/memory_stores/$MEMORY_STORE_ID/memories" \
    -H 'anthropic-version: 2026-10-21' \
    -H 'anthropic-beta: agent-memory-2026-07-22' \
    --aws-sigv4 "aws:amz:$AWS_REGION:aws-external-anthropic" \
    --user "$AWS_ACCESS_KEY_ID:$AWS_SECRET_ACCESS_KEY" \
    -H "x-amz-security-token: $AWS_SESSION_TOKEN" \
    -H "anthropic-workspace-id: $ANTHROPIC_AWS_WORKSPACE_ID"
```

## Example (Google Cloud, Anthropic managed)

```bash
# Authenticate with an access token from Application Default Credentials.
curl "https://claude.googleapis.com/v1/projects/$ANTHROPIC_GOOGLE_CLOUD_PROJECT/locations/global/workspaces/$ANTHROPIC_GOOGLE_CLOUD_WORKSPACE_ID/invoke/v1/memory_stores/$MEMORY_STORE_ID/memories" \
    -H 'anthropic-version: 2026-10-21' \
    -H 'anthropic-beta: agent-memory-2026-07-22' \
    -H "Authorization: Bearer $(gcloud auth application-default print-access-token)"
```