---
title: List Memory Stores (Amazon Bedrock)
url: https://platform.claude.com/docs/en/api/beta/bedrock/memory_stores/list
---

# List Memory Stores (Amazon Bedrock)

**GET** `/anthropic/v1/memory_stores`

Lists memory stores, newest first, one page at a time.

## Query parameters

- `"created_at[gte]": optional string`

  Return only memory stores created at or after this time (inclusive).

  format: date-time

- `"created_at[lte]": optional string`

  Return only memory stores created at or before this time (inclusive).

  format: date-time

- `created_by_me: optional boolean`

  When true, return only memory stores that the caller created. Defaults to false.

- `include_archived: optional boolean`

  When true, include archived memory stores in the results. Defaults to false.

- `limit: optional number`

  Maximum number of memory stores to return per page. Defaults to 20; the maximum is 100.

  format: int32, maximum: 100

- `page: optional string`

  Opaque pagination cursor from a previous response. It doesn't carry filters: resend them with every request.
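A minimal sketch of how these parameters could be combined into a query string, with the filters repeated whether or not a cursor is present. The `build_query` helper and the chosen filter values are hypothetical, and the sketch assumes brackets in parameter names and `:` or `+` in timestamps should be percent-encoded.

```bash
# Hypothetical helper: $1 = lower-bound timestamp, $2 = optional page cursor.
build_query() {
  # Assumption: ':' and '+' in the timestamp need percent-encoding.
  since=$(printf '%s\n' "$1" | sed -e 's/:/%3A/g' -e 's/+/%2B/g')

  # "created_at[gte]" with its brackets encoded as %5B and %5D.
  query="created_at%5Bgte%5D=${since}&created_by_me=true&limit=100"

  # The cursor carries no filters, so it is appended to the same filter set.
  if [ -n "${2:-}" ]; then
    query="${query}&page=$2"
  fi
  printf '%s\n' "$query"
}

build_query '2026-03-01T00:00:00Z'
# created_at%5Bgte%5D=2026-03-01T00%3A00%3A00Z&created_by_me=true&limit=100
```

The cursor is appended unencoded because the documented `next_page` pattern contains only URL-safe characters.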

## Headers

- `"anthropic-version": optional string`

  The version of the Claude API you want to use.

  Read more about [versioning and our version history](https://platform.claude.com/docs/en/api/versioning?sdk=http).

- `"anthropic-beta": optional array of AnthropicBeta`

  This endpoint is in beta, so requests must include `managed-agents-2026-04-01` in this header even though the header is typed as optional.

  - `string`

  - `"computer-use-2024-10-22"`

  - `"computer-use-2025-01-24"`

  - `"output-128k-2025-02-19"`

  - `"mcp-client-2025-04-04"`

  - `"mcp-client-2025-11-20"`

  - `"dev-full-thinking-2025-05-14"`

  - `"interleaved-thinking-2025-05-14"`

  - `"code-execution-2025-05-22"`

  - `"context-1m-2025-08-07"`

  - `"context-management-2025-06-27"`

  - `"model-context-window-exceeded-2025-08-26"`

  - `"fast-mode-2026-02-01"`

  - `"output-300k-2026-03-24"`

  - `"user-profiles-2026-03-24"`

  - `"user-profiles-2026-08-18"`

  - `"user-profiles-2026-09-04"`

  - `"advisor-tool-2026-03-01"`

  - `"managed-agents-2026-04-01"`

  - `"dreaming-2026-04-21"`

  - `"thinking-token-count-2026-05-13"`

  - `"server-side-fallback-2026-06-01"`

  - `"server-side-fallback-2026-07-01"`

  - `"fallback-credit-2026-06-01"`

  - `"fallback-credit-2026-07-01"`

  - `"agent-memory-2026-07-22"`

  - `"mid-conversation-tool-changes-2026-07-01"`

  - `"compact-2026-01-12"`

  - `"computer-use-2025-11-24"`

  - `"mcp-tunnels-2026-06-22"`

  - `"structured-outputs-2025-11-13"`

  - `"task-budgets-2026-03-13"`

  - `"thinking-display-updates-2026-08-18"`

  - `"mid-conversation-output-config-2026-07-01"`

  - `"thinking-binding-controls-2026-08-01"`

  - `"mid-conversation-system-clear-at-2026-08-21"`

  - `"compact-2026-09-04"`

  - `"inline-tools-2026-09-15"`

  - `"mcp-client-2026-09-15"`

  - `"ce-plugins-2026-09-01"`

  - `"spend-limit-reads-2026-09-26"`

  - `"telemetry-destinations-2026-08-11"`

  - `"webhooks-2026-10-07"`

  - `"admin-user-sign-out-2026-10-08"`

  - `"message-threads-2026-08-12"`

  - `"analytics-usage-cost-2026-08-24"`

  - `"experimental-claude-tag-2026-10-21"`

  - `"admin-ip-allowlist-2026-10-22"`

  - `"ce-claude-code-managed-settings-2026-10-06"`

  - `"ce-connectors-2026-09-16"`

  - `"ce-project-tags-2026-10-09"`

  - `"efs-2026-10-01"`

  - `"google-managed-data-controls-2026-09-01"`

  - `"mcp-client-2026-11-21"`

  - `"platform-efs-attestation-2026-11-05"`

  - `"resumption-2026-10-08"`

  - `"thinking-display-titles-2026-12-01"`

  - `"user-profiles-billing-2026-10-01"`
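One way to keep the required beta value in the header when other values are added is sketched here. The `beta_header` helper is hypothetical, and the sketch assumes the array is sent as a single comma-separated header value.

```bash
# Hypothetical helper: prints an anthropic-beta header for any extra betas given.
beta_header() {
  required='managed-agents-2026-04-01'
  value=$required
  for beta in "$@"; do
    # Skip the required value so it is not listed twice.
    if [ "$beta" != "$required" ]; then
      # Assumption: multiple values are joined with commas.
      value="$value,$beta"
    fi
  done
  printf 'anthropic-beta: %s\n' "$value"
}

beta_header
# anthropic-beta: managed-agents-2026-04-01
```

The output can be passed to curl as `-H "$(beta_header)"`.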

## Returns

- `data: array of BetaManagedAgentsBedrockMemoryStoreListItem`

  Memory stores on this page, newest first.

  - `type: "memory_store"`

  - `id: string`

    The unique ID of the memory store (`memstore_...`). Use it to attach the store to a session.

    pattern: ^memstore_(local_)?[0-9A-Za-z]{24}$

  - `archived_at: string or null`

    When the memory store was archived. Null if it has not been archived.

    format: date-time

  - `created_at: string`

    When the memory store was created.

    format: date-time

  - `created_by_me: boolean`

    True if the caller making this list request created the memory store; otherwise false.

  - `name: string`

    Human-readable name for the store.

  - `resource_arn: string or null`

    ARN of the memory store itself, not of an IAM role. It never changes. Null for a store that was created without one.

    maxLength: 512

  - `updated_at: string`

    When the memory store was last changed. Archiving the store also updates this value, but only the first time the store is archived.

    format: date-time

- `next_page: string or null`

  Opaque cursor for the next page, or `null` if there are no more results.

  pattern: ^page_[A-Za-z0-9_-]+$
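The `id` and `next_page` patterns can serve as a client-side sanity check before a value is reused in another request. A minimal sketch, in which the two function names are hypothetical and the regular expressions are the ones documented for those fields:

```bash
# Hypothetical helper: succeeds if $1 matches the documented `id` pattern.
is_store_id() {
  printf '%s\n' "$1" | grep -Eq '^memstore_(local_)?[0-9A-Za-z]{24}$'
}

# Hypothetical helper: succeeds if $1 matches the documented `next_page` pattern.
is_page_cursor() {
  printf '%s\n' "$1" | grep -Eq '^page_[A-Za-z0-9_-]+$'
}

if is_store_id 'memstore_01Wf3kQ8tZxB2mVr7HcJ4aNd'; then
  echo 'well-formed id'
fi
```

A match only shows that the value is well-formed, not that the store exists or that the cursor is usable.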

## Example

```bash
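# --aws-sigv4 requires curl 7.75.0 or later.
# The x-amz-security-token header applies to temporary AWS credentials.
curl "https://bedrock.$AWS_REGION.amazonaws.com/anthropic/v1/memory_stores" \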
    -H 'anthropic-version: 2026-10-21' \
    -H 'anthropic-beta: managed-agents-2026-04-01' \
    --aws-sigv4 "aws:amz:$AWS_REGION:bedrock" \
    --user "$AWS_ACCESS_KEY_ID:$AWS_SECRET_ACCESS_KEY" \
    -H "x-amz-security-token: $AWS_SESSION_TOKEN"
```

### Response (200)

```json
{
  "data": [
    {
      "id": "memstore_01Wf3kQ8tZxB2mVr7HcJ4aNd",
      "archived_at": null,
      "created_at": "2026-03-15T10:00:00Z",
      "created_by_me": true,
      "name": "User Preferences",
      "resource_arn": null,
      "type": "memory_store",
      "updated_at": "2026-03-15T10:00:00Z"
    }
  ],
  "next_page": "page_N"
}
```
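Because this response has a non-null `next_page`, more results remain. A minimal sketch of following the cursor until it is `null`, reusing the request from the example: the three function names are hypothetical, and the `sed` extraction assumes the `next_page` key and its value appear on the same line of the response.

```bash
# Hypothetical helper: fetches one page. $1 = encoded query string.
fetch_page() {
  curl --silent --show-error --fail \
      "https://bedrock.$AWS_REGION.amazonaws.com/anthropic/v1/memory_stores?$1" \
      -H 'anthropic-version: 2026-10-21' \
      -H 'anthropic-beta: managed-agents-2026-04-01' \
      --aws-sigv4 "aws:amz:$AWS_REGION:bedrock" \
      --user "$AWS_ACCESS_KEY_ID:$AWS_SECRET_ACCESS_KEY" \
      -H "x-amz-security-token: $AWS_SESSION_TOKEN"
}

# Hypothetical helper: prints the cursor, or nothing when next_page is null.
# Assumption: the key and its value are on the same line.
next_cursor() {
  printf '%s\n' "$1" |
    sed -n 's/.*"next_page"[[:space:]]*:[[:space:]]*"\(page_[A-Za-z0-9_-]*\)".*/\1/p'
}

# Hypothetical helper: prints every page body. $1 = non-empty encoded filters.
list_all_pages() {
  filters=$1
  cursor=''
  while :; do
    # Resend the filters each time; add page only once a cursor exists.
    body=$(fetch_page "${filters}${cursor:+&page=$cursor}") || return 1
    printf '%s\n' "$body"
    cursor=$(next_cursor "$body")
    [ -n "$cursor" ] || break
  done
}
```

For example, `list_all_pages 'include_archived=true&limit=100'` would print each page of results, archived stores included. A JSON parser is a sturdier choice than `sed` when one is available.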