---
title: List Memory Stores
url: https://platform.claude.com/docs/en/api/beta/memory_stores/list
---

# List Memory Stores

See the [Amazon Bedrock version](/docs/en/api/http/beta/bedrock/memory_stores/list.md) of this page.

**GET** `/v1/memory_stores`

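Lists memory stores, newest first. Results are paginated, and archived stores are excluded unless `include_archived` is `true`.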

## Query parameters

- `"created_at[gte]": optional string`

  Return only memory stores created at or after this time.

  format: date-time

- `"created_at[lte]": optional string`

  Return only memory stores created at or before this time.

  format: date-time

- `include_archived: optional boolean`

  When `true`, archived stores are included in the results. Defaults to `false` (archived stores are excluded).

- `limit: optional number`

  Maximum number of stores to return per page. Must be between 1 and 100. Defaults to 20 when omitted.

  format: int32, minimum: 1, maximum: 100

- `page: optional string`

  The `next_page` value from a previous response, to get the next page. Omit it to get the first page.
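
The bracketed parameter names need some care on the command line. This is a minimal sketch of combining the filters above into one request. The helper name `list_stores_between` and the `limit` of 50 are illustrative, and the sketch uses RFC 3339 timestamps for the `date-time` values.

```bash
# list_stores_between is a hypothetical helper name, not part of any SDK or CLI.
# Usage: list_stores_between START END
list_stores_between() {
  # -G sends the data as a query string on a GET request.
  # --data-urlencode encodes only the value, so the names are sent as written.
  # The limit of 50 is an arbitrary choice within the allowed 1 to 100 range.
  curl -sS -G https://api.anthropic.com/v1/memory_stores \
      --data-urlencode "created_at[gte]=$1" \
      --data-urlencode "created_at[lte]=$2" \
      -d include_archived=true \
      -d limit=50 \
      -H 'anthropic-version: 2026-10-21' \
      -H 'anthropic-beta: agent-memory-2026-07-22' \
      -H "Authorization: Bearer $ANTHROPIC_API_KEY"
}
```

For example, `list_stores_between 2026-03-01T00:00:00Z 2026-03-31T23:59:59Z` requests the first page of stores created in March 2026, archived stores included.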

## Headers

- `"anthropic-version": optional string`

  The version of the Claude API you want to use.

  Read more about [versioning and our version history](https://platform.claude.com/docs/en/api/versioning?sdk=http).

- `"anthropic-beta": optional array of AnthropicBeta`

  Although this header is typed as optional, this endpoint is in beta, so requests must send `agent-memory-2026-07-22` or `managed-agents-2026-04-01` in it.

  - `string`

  - `"computer-use-2024-10-22"`

  - `"computer-use-2025-01-24"`

  - `"output-128k-2025-02-19"`

  - `"mcp-client-2025-04-04"`

  - `"mcp-client-2025-11-20"`

  - `"dev-full-thinking-2025-05-14"`

  - `"interleaved-thinking-2025-05-14"`

  - `"code-execution-2025-05-22"`

  - `"context-1m-2025-08-07"`

  - `"context-management-2025-06-27"`

  - `"model-context-window-exceeded-2025-08-26"`

  - `"fast-mode-2026-02-01"`

  - `"output-300k-2026-03-24"`

  - `"user-profiles-2026-03-24"`

  - `"user-profiles-2026-08-18"`

  - `"user-profiles-2026-09-04"`

  - `"advisor-tool-2026-03-01"`

  - `"managed-agents-2026-04-01"`

  - `"dreaming-2026-04-21"`

  - `"thinking-token-count-2026-05-13"`

  - `"server-side-fallback-2026-06-01"`

  - `"server-side-fallback-2026-07-01"`

  - `"fallback-credit-2026-06-01"`

  - `"fallback-credit-2026-07-01"`

  - `"agent-memory-2026-07-22"`

  - `"mid-conversation-tool-changes-2026-07-01"`

  - `"compact-2026-01-12"`

  - `"computer-use-2025-11-24"`

  - `"mcp-tunnels-2026-06-22"`

  - `"structured-outputs-2025-11-13"`

  - `"task-budgets-2026-03-13"`

  - `"thinking-display-updates-2026-08-18"`

  - `"mid-conversation-output-config-2026-07-01"`

  - `"thinking-binding-controls-2026-08-01"`

  - `"mid-conversation-system-clear-at-2026-08-21"`

  - `"compact-2026-09-04"`

  - `"inline-tools-2026-09-15"`

  - `"mcp-client-2026-09-15"`

  - `"ce-plugins-2026-09-01"`

  - `"spend-limit-reads-2026-09-26"`

  - `"telemetry-destinations-2026-08-11"`

  - `"webhooks-2026-10-07"`

  - `"admin-user-sign-out-2026-10-08"`

  - `"message-threads-2026-08-12"`

  - `"analytics-usage-cost-2026-08-24"`

  - `"experimental-claude-tag-2026-10-21"`

  - `"admin-ip-allowlist-2026-10-22"`

  - `"ce-claude-code-managed-settings-2026-10-06"`

  - `"ce-connectors-2026-09-16"`

  - `"ce-project-tags-2026-10-09"`

  - `"efs-2026-10-01"`

  - `"google-managed-data-controls-2026-09-01"`

  - `"mcp-client-2026-11-21"`

  - `"platform-efs-attestation-2026-11-05"`

  - `"resumption-2026-10-08"`

  - `"thinking-display-titles-2026-12-01"`

  - `"user-profiles-billing-2026-10-01"`

- `"anthropic-workspace-id": optional string`

  Selects the Workspace for this request. The value is a Workspace ID (for example, `wrkspc_011CZkZaBF1tNoB5wlCeusgy`).

  Only needed for credentials that can act on more than one Workspace. A credential that belongs to a specific Workspace may omit it; if sent, it must match that Workspace.
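
Because the Workspace header is needed only for some credentials, a script can send it conditionally. This is a minimal Bash sketch; the helper name `list_stores` and the variable `WORKSPACE_ID` are hypothetical names chosen for illustration.

```bash
# list_stores and WORKSPACE_ID are hypothetical names, not part of any SDK or CLI.
list_stores() {
  # The last line expands to the -H flag and its header only when WORKSPACE_ID
  # is set and non-empty; otherwise it expands to nothing. It is left unquoted
  # on purpose so that the flag and the header become two separate arguments.
  curl -sS https://api.anthropic.com/v1/memory_stores \
      -H 'anthropic-version: 2026-10-21' \
      -H 'anthropic-beta: agent-memory-2026-07-22' \
      -H "Authorization: Bearer $ANTHROPIC_API_KEY" \
      ${WORKSPACE_ID:+-H "anthropic-workspace-id: $WORKSPACE_ID"}
}
```

Leave `WORKSPACE_ID` unset for a credential that belongs to one Workspace, and set it for a credential that can act on several.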

## Returns

- `data: optional array of BetaManagedAgentsMemoryStore`

  Memory stores on this page, newest first. Empty when no stores match the filters.

  - `type: "memory_store"`

  - `id: string`

    The unique ID of the memory store (`memstore_...`). Use it to attach the store to a session.

  - `archived_at: string or null`

    When the memory store was archived, in RFC 3339 format, or `null` if it hasn't been archived.

    Archiving can't be undone. An archived store can't be attached to new sessions. You can't create or update its memories or update the store. You can still read and delete its memories, redact their versions, and delete the store.

    See the [memory guide](https://platform.claude.com/docs/en/managed-agents/memory?sdk=http#archive-a-store) to learn more about archiving.

    format: date-time

  - `created_at: string`

    When the memory store was created, in RFC 3339 format.

    format: date-time

  - `description: string`

    Free-text description of what the store contains, up to 1,024 characters. Included in the agent's system prompt when the store is attached, so word it to be useful to the agent. Empty string when unset.

  - `metadata: map[string]`

    Key-value pairs for your own use, such as the end user that the store belongs to.

    A store has at most 16 pairs. Keys are 1 to 64 characters long, and values are at most 512 characters long. You can't filter lists by metadata.

  - `name: string`

    Human-readable name for the store, 1 to 255 characters long. The store's mount-path slug under `/mnt/memory/` is derived from this name.

  - `updated_at: string`

    When the memory store was last changed, in RFC 3339 format.

    Changing the store's `name`, `description`, or `metadata` updates this timestamp, and so does archiving the store. Changes to the store's memories don't.

    format: date-time

- `next_page: optional string or null`

  The value to pass as `page` to get the next page, or `null` if there are no more results.
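
To collect every store, pass `next_page` back as `page` until it is `null`. This is a minimal sketch of that loop, assuming `jq` is installed and that the other query parameters stay the same from page to page. The helper name `list_all_stores` is hypothetical.

```bash
# list_all_stores is a hypothetical helper name. Assumes jq is installed.
# Prints one compact JSON object per memory store.
list_all_stores() {
  local page="" body
  while :; do
    # The page parameter is omitted on the first request. Later requests
    # URL-encode the cursor and repeat the same limit (an assumption).
    # -f makes curl exit non-zero on HTTP errors, which stops the loop.
    body=$(curl -fsS -G https://api.anthropic.com/v1/memory_stores \
        -d limit=100 \
        ${page:+--data-urlencode "page=$page"} \
        -H 'anthropic-version: 2026-10-21' \
        -H 'anthropic-beta: agent-memory-2026-07-22' \
        -H "Authorization: Bearer $ANTHROPIC_API_KEY") || return 1

    # data is optional, so []? prints nothing when it is missing.
    printf '%s' "$body" | jq -c '.data[]?'

    # A null or missing next_page becomes an empty string and ends the loop.
    page=$(printf '%s' "$body" | jq -r '.next_page // empty')
    [ -n "$page" ] || break
  done
}
```

The cursor is passed back unchanged and URL-encoded, since it can contain characters such as `=`.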

## Example

```bash
# List the first page of memory stores with the default filters.
curl https://api.anthropic.com/v1/memory_stores \
    -H 'anthropic-version: 2026-10-21' \
    -H 'anthropic-beta: agent-memory-2026-07-22' \
    -H "Authorization: Bearer $ANTHROPIC_API_KEY"
```

### Response (200)

```json
{
  "data": [
    {
      "id": "memstore_01Wf3kQ8tZxB2mVr7HcJ4aNd",
      "archived_at": null,
      "created_at": "2026-03-15T10:00:00Z",
      "description": "Per-user preferences and project context.",
      "metadata": {},
      "name": "User Preferences",
      "type": "memory_store",
      "updated_at": "2026-03-15T10:00:00Z"
    }
  ],
  "next_page": "page_MjAyNS0wNS0xNFQwMDowMDowMFo="
}
```
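
Since the endpoint can't filter by metadata, one option is to filter a response of this shape on the client. This is a minimal sketch, assuming `jq` is installed. The helper name `stores_with_metadata` is hypothetical.

```bash
# stores_with_metadata is a hypothetical helper name. Assumes jq is installed.
# Usage: stores_with_metadata KEY VALUE < response.json
stores_with_metadata() {
  # --arg passes the key and value as strings, so they need no extra escaping.
  # A missing key reads as null, so stores without it are skipped.
  jq -r --arg key "$1" --arg value "$2" \
      '.data[]? | select(.metadata[$key] == $value) | .id'
}
```

For example, piping a response into `stores_with_metadata user_id u_123` (a hypothetical key and value) prints the ID of each matching store. It sees only the page it is given, so run it on every page to cover all stores.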

## Example (Claude Platform on AWS)

```bash
# Sign the request with AWS Signature Version 4 instead of sending an API key.
curl "https://aws-external-anthropic.$AWS_REGION.api.aws/v1/memory_stores" \
    -H 'anthropic-version: 2026-10-21' \
    -H 'anthropic-beta: agent-memory-2026-07-22' \
    --aws-sigv4 "aws:amz:$AWS_REGION:aws-external-anthropic" \
    --user "$AWS_ACCESS_KEY_ID:$AWS_SECRET_ACCESS_KEY" \
    -H "x-amz-security-token: $AWS_SESSION_TOKEN" \
    -H "anthropic-workspace-id: $ANTHROPIC_AWS_WORKSPACE_ID"
```

## Example (Google Cloud, Anthropic managed)

```bash
# Authenticate with an access token from Application Default Credentials.
curl "https://claude.googleapis.com/v1/projects/$ANTHROPIC_GOOGLE_CLOUD_PROJECT/locations/global/workspaces/$ANTHROPIC_GOOGLE_CLOUD_WORKSPACE_ID/invoke/v1/memory_stores" \
    -H 'anthropic-version: 2026-10-21' \
    -H 'anthropic-beta: agent-memory-2026-07-22' \
    -H "Authorization: Bearer $(gcloud auth application-default print-access-token)"
```