---
title: List Memory Versions (Amazon Bedrock)
url: https://platform.claude.com/docs/en/api/beta/bedrock/memory_stores/memory_versions/list
---

# List Memory Versions (Amazon Bedrock)

**GET** `/anthropic/v1/memory_stores/{memory_store_id}/memory_versions`

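Lists the versions of the memories in a memory store, newest first. Results are paginated and can be filtered by memory, operation, creation time, or who wrote them.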

## Path parameters

- `memory_store_id: string`

  The ID of the memory store whose version history you want to list (`memstore_...`).
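
A minimal sketch of building the request URL and catching a malformed ID before sending anything. The `versions_url` helper is hypothetical, and it assumes the path parameter follows the same pattern documented for `memory_store_id` in the response.

```bash
# Hypothetical helper: print the list URL for a region ($1) and store ID ($2).
versions_url() {
  # Assumption: the path parameter uses the response's memory_store_id pattern.
  if ! printf '%s\n' "$2" | grep -Eq '^memstore_(local_)?[0-9A-Za-z]{24}$'; then
    echo "invalid memory_store_id: $2" >&2
    return 1
  fi
  printf 'https://bedrock.%s.amazonaws.com/anthropic/v1/memory_stores/%s/memory_versions\n' "$1" "$2"
}

# us-east-1 is an illustrative region.
versions_url us-east-1 memstore_01Wf3kQ8tZxB2mVr7HcJ4aNd
```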

## Query parameters

- `"created_at[gte]": optional string`

  Return versions created at or after this time (inclusive).

  format: date-time

- `"created_at[lte]": optional string`

  Return versions created at or before this time (inclusive).

  format: date-time

- `created_by_me: optional boolean`

  When `true`, return only versions that the caller wrote through the API. Defaults to `false`.

- `limit: optional number`

  The maximum number of versions to return per page, from 1 to 100. Defaults to 20. With `view=full`, a page holds at most 20 versions.

  format: int32

- `memory_id: optional string`

  Return only versions of the memory with this ID (`mem_...`). The filter follows renames and still works after the memory is deleted.

- `operation: optional BetaManagedAgentsMemoryVersionOperation`

  Return only versions that record this kind of change.

  - `"created"`

    The memory was created. This is the first version in any memory's lineage.

  - `"modified"`

    The memory's `content`, `path`, or both were changed via update. Writes the agent makes through the filesystem mount also appear as `modified`.

  - `"deleted"`

    The memory was deleted. The `content`, `content_size_bytes`, and `content_sha256` fields are `null` on this version. The preceding version, while it is retained, records the deleted content's size and hash.

- `page: optional string`

  Opaque pagination cursor: the `next_page` value from a previous response.

- `session_id: optional string`

  Return only versions written by an agent in the session with this ID (`sesn_...`).

- `session_thread_id: optional string`

  Return only versions written by the agent of the thread with this ID (`sthr_...`).

- `tool_use_id: optional string`

  Return only the version appended by the tool call with this `agent.tool_use` event ID (`sevt_...`), if that call appended one.

- `view: optional BetaManagedAgentsMemoryView`

  Whether a `memory` or `memory_version` in the response includes its `content`. Defaults to `full` on retrieve operations and to `basic` on list, create, and update operations.

  With `full`, list operations return at most 20 items per page.

  - `"basic"`

    Return the object with `content` set to `null`. The `content_size_bytes` and `content_sha256` fields remain populated (except on deleted or redacted versions), so sync clients can diff without fetching content.

  - `"full"`

    Return the object with `content` populated. On list endpoints, `view=full` caps `limit` at 20.
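
The filters above can be combined in one request. This minimal sketch lists the `modified` versions of one memory within a time window, with content included. The `list_modified_versions` helper is hypothetical, and the sketch assumes that filters combine with AND, that the server accepts percent-encoded brackets in `created_at[gte]` and `created_at[lte]`, and that the environment variables match the request example on this page.

```bash
# Hypothetical helper: $1 = memory ID, $2 = window start, $3 = window end.
# Assumption: filters combine with AND and %5B / %5D decode to [ and ].
list_modified_versions() {
  # --get moves the data into the query string. --data-urlencode encodes only
  # the value, so the brackets in the parameter names are pre-encoded.
  curl --fail --silent --show-error --get \
    "https://bedrock.$AWS_REGION.amazonaws.com/anthropic/v1/memory_stores/$MEMORY_STORE_ID/memory_versions" \
    --data-urlencode "created_at%5Bgte%5D=$2" \
    --data-urlencode "created_at%5Blte%5D=$3" \
    --data-urlencode "limit=20" \
    --data-urlencode "memory_id=$1" \
    --data-urlencode "operation=modified" \
    --data-urlencode "view=full" \
    -H 'anthropic-version: 2026-10-21' \
    -H 'anthropic-beta: managed-agents-2026-04-01' \
    --aws-sigv4 "aws:amz:$AWS_REGION:bedrock" \
    --user "$AWS_ACCESS_KEY_ID:$AWS_SECRET_ACCESS_KEY" \
    -H "x-amz-security-token: $AWS_SESSION_TOKEN"
}

# Usage (illustrative time window):
# list_modified_versions mem_011CZkZ9X2dpNyB6YbtxvB6e 2026-03-01T00:00:00Z 2026-03-31T23:59:59Z
```

`limit` is 20 because `view=full` caps the page at that size. The parameters are listed alphabetically as a precaution: SigV4 signs a sorted query string, and older curl versions may not sort it for you.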

## Headers

- `"anthropic-version": optional string`

  The version of the Claude API you want to use.

  Read more about [versioning and our version history](https://platform.claude.com/docs/en/api/versioning?sdk=http).

- `"anthropic-beta": optional array of AnthropicBeta`

  Although the header is typed as optional, this endpoint is in beta: requests must include `managed-agents-2026-04-01` in this header.

  - `string`

  - `"computer-use-2024-10-22"`

  - `"computer-use-2025-01-24"`

  - `"output-128k-2025-02-19"`

  - `"mcp-client-2025-04-04"`

  - `"mcp-client-2025-11-20"`

  - `"dev-full-thinking-2025-05-14"`

  - `"interleaved-thinking-2025-05-14"`

  - `"code-execution-2025-05-22"`

  - `"context-1m-2025-08-07"`

  - `"context-management-2025-06-27"`

  - `"model-context-window-exceeded-2025-08-26"`

  - `"fast-mode-2026-02-01"`

  - `"output-300k-2026-03-24"`

  - `"user-profiles-2026-03-24"`

  - `"user-profiles-2026-08-18"`

  - `"user-profiles-2026-09-04"`

  - `"advisor-tool-2026-03-01"`

  - `"managed-agents-2026-04-01"`

  - `"dreaming-2026-04-21"`

  - `"thinking-token-count-2026-05-13"`

  - `"server-side-fallback-2026-06-01"`

  - `"server-side-fallback-2026-07-01"`

  - `"fallback-credit-2026-06-01"`

  - `"fallback-credit-2026-07-01"`

  - `"agent-memory-2026-07-22"`

  - `"mid-conversation-tool-changes-2026-07-01"`

  - `"compact-2026-01-12"`

  - `"computer-use-2025-11-24"`

  - `"mcp-tunnels-2026-06-22"`

  - `"structured-outputs-2025-11-13"`

  - `"task-budgets-2026-03-13"`

  - `"thinking-display-updates-2026-08-18"`

  - `"mid-conversation-output-config-2026-07-01"`

  - `"thinking-binding-controls-2026-08-01"`

  - `"mid-conversation-system-clear-at-2026-08-21"`

  - `"compact-2026-09-04"`

  - `"inline-tools-2026-09-15"`

  - `"mcp-client-2026-09-15"`

  - `"ce-plugins-2026-09-01"`

  - `"spend-limit-reads-2026-09-26"`

  - `"telemetry-destinations-2026-08-11"`

  - `"webhooks-2026-10-07"`

  - `"admin-user-sign-out-2026-10-08"`

  - `"message-threads-2026-08-12"`

  - `"analytics-usage-cost-2026-08-24"`

  - `"experimental-claude-tag-2026-10-21"`

  - `"admin-ip-allowlist-2026-10-22"`

  - `"ce-claude-code-managed-settings-2026-10-06"`

  - `"ce-connectors-2026-09-16"`

  - `"ce-project-tags-2026-10-09"`

  - `"efs-2026-10-01"`

  - `"google-managed-data-controls-2026-09-01"`

  - `"mcp-client-2026-11-21"`

  - `"platform-efs-attestation-2026-11-05"`

  - `"resumption-2026-10-08"`

  - `"thinking-display-titles-2026-12-01"`

  - `"user-profiles-billing-2026-10-01"`

## Returns

- `data: array of BetaManagedAgentsBedrockMemoryVersion`

  Memory versions on this page, newest first.

  - `type: "memory_version"`

  - `id: string`

    Unique identifier for this version (a `memver_...` value).

    pattern: ^memver_(local_)?[0-9A-Za-z]{24}$

  - `content: string or null`

    The memory's UTF-8 text content as of this version. `null` when `view=basic`, when `operation` is `deleted`, or when redacted.

  - `content_sha256: string or null`

    Lowercase hex SHA-256 digest of `content` as of this version (64 characters). `null` when `operation` is `deleted` or when redacted.

  - `content_size_bytes: number or null`

    Size of `content` in bytes as of this version. `null` when `operation` is `deleted` or when redacted.

    format: int32

  - `created_at: string`

    When this version was written.

    format: date-time

  - `created_by: BetaManagedAgentsBedrockMemoryActor`

    Who made this change to the memory. Redacting the version doesn't change this field.

    - `BetaManagedAgentsBedrockSessionActor object`

      A write that an agent made through a memory tool.

      - `type: "session_actor"`

      - `session_id: string`

        ID of the session (`sesn_...`).

      - `session_thread_id: string`

        ID of the thread whose agent made the call (`sthr_...`).

        pattern: ^sthr_(local_)?01[1-9A-HJ-NP-Za-km-z]{22}$

      - `tool_use_id: string`

        The `id` of the call's `agent.tool_use` event (`sevt_...`).

        pattern: ^sevt_(local_)?01[1-9A-HJ-NP-Za-km-z]{22}$

    - `BetaManagedAgentsPersonActor object`

      A person who signed in through an identity provider.

      - `type: "person_actor"`

      - `issuer: string`

        The person's identity provider.

        maxLength: 512

      - `subject: string`

        The person's subject identifier at that identity provider.

        maxLength: 1024

    - `BetaManagedAgentsRoleActor object`

      An IAM role.

      - `type: "role_actor"`

      - `arn: string`

        The IAM role's ARN.

        maxLength: 768

      - `role_id: string`

        The IAM role's unique ID.

        maxLength: 128

    - `BetaManagedAgentsIAMUserActor object`

      An IAM user.

      - `type: "iam_user_actor"`

      - `arn: string`

        The IAM user's ARN at the time of the request. Renaming the user changes its ARN but not its ID.

        maxLength: 768

      - `iam_user_id: string`

        The IAM user's unique ID.

        maxLength: 128

    - `BetaManagedAgentsRootUserActor object`

      The root user of an AWS account.

      - `type: "root_user_actor"`

      - `arn: string`

        The root user's ARN.

        maxLength: 768

  - `memory_id: string`

    The ID of the memory that this version belongs to (`mem_...`). It stays valid as a filter after the memory is deleted.

    pattern: ^mem_(local_)?[0-9A-Za-z]{24}$

  - `memory_store_id: string`

    The ID of the memory store that this version belongs to (`memstore_...`).

    pattern: ^memstore_(local_)?[0-9A-Za-z]{24}$

  - `operation: BetaManagedAgentsMemoryVersionOperation`

    The kind of change this version records: `created`, `modified`, or `deleted`.

    - `"created"`

      The memory was created. This is the first version in any memory's lineage.

    - `"modified"`

      The memory's `content`, `path`, or both were changed via update. Writes the agent makes through the filesystem mount also appear as `modified`.

    - `"deleted"`

      The memory was deleted. The `content`, `content_size_bytes`, and `content_sha256` fields are `null` on this version. The preceding version, while it is retained, records the deleted content's size and hash.

  - `path: string or null`

    The memory's path at the time of this write. `null` when redacted.

  - `redacted_at: string or null`

    When the version was redacted, or `null` if it hasn't been.

    format: date-time

  - `redacted_by: BetaManagedAgentsCallerIdentity or null`

    The caller that redacted this version, or `null` if it has not been redacted. This is never a session actor, because no memory tool redacts versions.

    - `BetaManagedAgentsPersonActor object`

      A person who signed in through an identity provider.

    - `BetaManagedAgentsRoleActor object`

      An IAM role.

    - `BetaManagedAgentsIAMUserActor object`

      An IAM user.

    - `BetaManagedAgentsRootUserActor object`

      The root user of an AWS account.

- `next_page: string or null`

  Opaque cursor for the next page, or `null` if there are no more results.

  pattern: ^page_[A-Za-z0-9_-]+$
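
The fields above are enough to compare a local copy against a version without fetching `content`. A minimal sketch, assuming the local file holds exactly the same UTF-8 bytes as `content`, that JSON `null` is passed as the literal string `null`, and that GNU `sha256sum` is available. The `compare_version` helper is hypothetical.

```bash
# Hypothetical helper. Arguments:
#   $1 local file, $2 operation, $3 redacted_at, $4 content_sha256, $5 content_size_bytes
# Assumption: JSON null is passed as the string "null".
compare_version() {
  # Deleted and redacted versions have no hash or size to compare against.
  if [ "$2" = deleted ]; then echo deleted; return 0; fi
  if [ "$3" != null ]; then echo redacted; return 0; fi

  # Check the size first, since a mismatch makes hashing unnecessary.
  size=$(wc -c < "$1" | tr -d ' ')
  if [ "$size" != "$5" ]; then echo changed; return 0; fi

  # sha256sum prints lowercase hex, the same form as content_sha256.
  hash=$(sha256sum < "$1" | cut -d ' ' -f 1)
  if [ "$hash" = "$4" ]; then echo same; else echo changed; fi
}

# Illustrative local file containing the three bytes "abc".
sample=$(mktemp)
printf 'abc' > "$sample"
compare_version "$sample" modified null \
  ba7816bf8f01cfea414140de5dae2223b00361a396177a9cb410ff61f20015ad 3
# same
rm -f "$sample"
```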

## Example

```bash
# Sign the request with AWS SigV4 (--aws-sigv4 requires curl 7.75.0 or later).
# The x-amz-security-token header is needed only for temporary credentials.
curl "https://bedrock.$AWS_REGION.amazonaws.com/anthropic/v1/memory_stores/$MEMORY_STORE_ID/memory_versions" \
    -H 'anthropic-version: 2026-10-21' \
    -H 'anthropic-beta: managed-agents-2026-04-01' \
    --aws-sigv4 "aws:amz:$AWS_REGION:bedrock" \
    --user "$AWS_ACCESS_KEY_ID:$AWS_SECRET_ACCESS_KEY" \
    -H "x-amz-security-token: $AWS_SESSION_TOKEN"
```

### Response (200)

```json
{
  "data": [
    {
      "id": "memver_011CZkZBJq5dWxk9fVLNcPht",
      "content": null,
      "content_sha256": "ba7936d94c84d948a2232088f78228f175df6a8353b2d5bc9228eee5794a0024",
      "content_size_bytes": 28,
      "created_at": "2026-03-15T10:00:00Z",
      "created_by": {
        "session_id": "sesn_011CZkZAtmR3yMPDzynEDxu7",
        "session_thread_id": "sthr_011CZkZVWa6oJjw1rgXZpnBt",
        "tool_use_id": "sevt_011CZkZHLu7fYzm1hXNPeRjv",
        "type": "session_actor"
      },
      "memory_id": "mem_011CZkZ9X2dpNyB6YbtxvB6e",
      "memory_store_id": "memstore_01Wf3kQ8tZxB2mVr7HcJ4aNd",
      "operation": "created",
      "path": "/preferences/formatting.md",
      "redacted_at": null,
      "redacted_by": null,
      "type": "memory_version"
    }
  ],
  "next_page": "page_N"
}
```
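
A non-null `next_page`, as in the response above, means more results are available. A minimal sketch of walking every page, assuming `next_page` is passed back unchanged as the `page` query parameter. The `fetch_page` and `list_all_pages` helpers are hypothetical.

```bash
# Hypothetical helper: fetch one page. $1 is the cursor (empty for the first page).
fetch_page() {
  curl --fail --silent --show-error --get \
    "https://bedrock.$AWS_REGION.amazonaws.com/anthropic/v1/memory_stores/$MEMORY_STORE_ID/memory_versions" \
    --data-urlencode "limit=100" \
    ${1:+--data-urlencode "page=$1"} \
    -H 'anthropic-version: 2026-10-21' \
    -H 'anthropic-beta: managed-agents-2026-04-01' \
    --aws-sigv4 "aws:amz:$AWS_REGION:bedrock" \
    --user "$AWS_ACCESS_KEY_ID:$AWS_SECRET_ACCESS_KEY" \
    -H "x-amz-security-token: $AWS_SESSION_TOKEN"
}

# Hypothetical helper: print each response body until next_page is null.
# Assumption: next_page is sent back as-is in the page parameter.
list_all_pages() {
  cursor=''
  while :; do
    body=$(fetch_page "$cursor") || return 1
    printf '%s\n' "$body"
    # Extract a quoted page_... cursor; a null next_page yields an empty string.
    cursor=$(printf '%s\n' "$body" |
      sed -n 's/.*"next_page"[[:space:]]*:[[:space:]]*"\(page_[A-Za-z0-9_-]*\)".*/\1/p')
    [ -n "$cursor" ] || break
  done
}

# Usage: list_all_pages > versions.txt
```

The `sed` extraction relies on the documented cursor pattern to avoid extra dependencies; a JSON parser is the more robust choice in production code.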