---
title: List Memory Versions
url: https://platform.claude.com/docs/en/api/beta/memory_stores/memory_versions/list
---

# List Memory Versions

See the [Amazon Bedrock version](/docs/en/api/http/beta/bedrock/memory_stores/memory_versions/list.md) of this page.

**GET** `/v1/memory_stores/{memory_store_id}/memory_versions`

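Lists the versions recorded in a memory store, newest first. Use the query parameters to filter by memory, operation, author, or creation time.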

## Path parameters

- `memory_store_id: string`

  The ID of the memory store whose version history to list (`memstore_...`).

## Query parameters

- `api_key_id: optional string`

  Return only versions written with the API key that has this ID (`apikey_...`).

- `"created_at[gte]": optional string`

  Return versions created at or after this time (inclusive).

  format: date-time

- `"created_at[lte]": optional string`

  Return versions created at or before this time (inclusive).

  format: date-time

- `limit: optional number`

  The maximum number of versions to return per page, from 1 to 100. Defaults to 20.

  With `view=full`, a page holds at most 20 versions.

  format: int32, maximum: 100

- `memory_id: optional string`

  Return only versions of the memory with this ID (`mem_...`).

  The filter still works after the memory is deleted. While that memory's versions are retained, the results include the version whose `operation` is `deleted`.

- `operation: optional BetaManagedAgentsMemoryVersionOperation`

  Return only versions that record this kind of change.

  - `"created"`

    The memory was created. This is the first version in the memory's lineage.

  - `"modified"`

    The memory's `content`, `path`, or both were changed via update. Writes the agent makes through the filesystem mount also appear as `modified`.

  - `"deleted"`

    The memory was deleted. The `content`, `content_size_bytes`, and `content_sha256` fields are `null` on this version. The preceding version, while it is retained, records the deleted content's size and hash.

- `page: optional string`

  The `next_page` value from a previous response, to get the next page. Omit it to get the first page.

- `service_account_id: optional string`

  Return only versions written by the service account with this ID (`svac_...`).

- `session_id: optional string`

  Return only versions written by the session with this ID (`sesn_...`).

- `view: optional BetaManagedAgentsMemoryView`

  Whether a `memory` or `memory_version` in the response includes its `content`. Defaults to `full` on retrieve operations and to `basic` on list, create, and update operations, so this endpoint defaults to `basic`.

  With `full`, list operations return at most 20 items per page.

  - `"basic"`

    Return the object with `content` set to `null`. The `content_size_bytes` and `content_sha256` fields remain populated (except on deleted or redacted versions), so sync clients can diff without fetching content.

  - `"full"`

    Return the object with `content` populated. On list endpoints, `view=full` caps `limit` at 20.
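
A minimal sketch of combining these filters to list the deletions in a time window. The helper name `list_deletions` is hypothetical. The URL and headers are copied from the example request on this page.

```bash
# list_deletions is a hypothetical helper: it requests `deleted` versions
# created between two RFC 3339 timestamps (both bounds inclusive).
list_deletions() {
  local from="$1" to="$2"
  # --get sends the --data-urlencode pairs as the query string.
  curl --silent --show-error --get \
    "https://api.anthropic.com/v1/memory_stores/$MEMORY_STORE_ID/memory_versions" \
    --data-urlencode 'operation=deleted' \
    --data-urlencode "created_at[gte]=$from" \
    --data-urlencode "created_at[lte]=$to" \
    --data-urlencode 'limit=100' \
    -H 'anthropic-version: 2026-10-21' \
    -H 'anthropic-beta: agent-memory-2026-07-22' \
    -H "Authorization: Bearer $ANTHROPIC_API_KEY"
}
```

For example, `list_deletions 2026-03-01T00:00:00Z 2026-03-31T23:59:59Z` requests the first page of deletions from March 2026. Using `--data-urlencode` matters for timestamps with an offset such as `+02:00`, because an unencoded `+` in a query string is commonly read as a space.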

## Headers

- `"anthropic-version": optional string`

  The version of the Claude API you want to use.

  See [versioning and version history](https://platform.claude.com/docs/en/api/versioning?sdk=http) for details.

- `"anthropic-beta": optional array of AnthropicBeta`

  Although the header is typed as optional, this endpoint is in beta, so requests must send `agent-memory-2026-07-22` or `managed-agents-2026-04-01` in it.

  - `string`

  - `"computer-use-2024-10-22"`

  - `"computer-use-2025-01-24"`

  - `"output-128k-2025-02-19"`

  - `"mcp-client-2025-04-04"`

  - `"mcp-client-2025-11-20"`

  - `"dev-full-thinking-2025-05-14"`

  - `"interleaved-thinking-2025-05-14"`

  - `"code-execution-2025-05-22"`

  - `"context-1m-2025-08-07"`

  - `"context-management-2025-06-27"`

  - `"model-context-window-exceeded-2025-08-26"`

  - `"fast-mode-2026-02-01"`

  - `"output-300k-2026-03-24"`

  - `"user-profiles-2026-03-24"`

  - `"user-profiles-2026-08-18"`

  - `"user-profiles-2026-09-04"`

  - `"advisor-tool-2026-03-01"`

  - `"managed-agents-2026-04-01"`

  - `"dreaming-2026-04-21"`

  - `"thinking-token-count-2026-05-13"`

  - `"server-side-fallback-2026-06-01"`

  - `"server-side-fallback-2026-07-01"`

  - `"fallback-credit-2026-06-01"`

  - `"fallback-credit-2026-07-01"`

  - `"agent-memory-2026-07-22"`

  - `"mid-conversation-tool-changes-2026-07-01"`

  - `"compact-2026-01-12"`

  - `"computer-use-2025-11-24"`

  - `"mcp-tunnels-2026-06-22"`

  - `"structured-outputs-2025-11-13"`

  - `"task-budgets-2026-03-13"`

  - `"thinking-display-updates-2026-08-18"`

  - `"mid-conversation-output-config-2026-07-01"`

  - `"thinking-binding-controls-2026-08-01"`

  - `"mid-conversation-system-clear-at-2026-08-21"`

  - `"compact-2026-09-04"`

  - `"inline-tools-2026-09-15"`

  - `"mcp-client-2026-09-15"`

  - `"ce-plugins-2026-09-01"`

  - `"spend-limit-reads-2026-09-26"`

  - `"telemetry-destinations-2026-08-11"`

  - `"webhooks-2026-10-07"`

  - `"admin-user-sign-out-2026-10-08"`

  - `"message-threads-2026-08-12"`

  - `"analytics-usage-cost-2026-08-24"`

  - `"experimental-claude-tag-2026-10-21"`

  - `"admin-ip-allowlist-2026-10-22"`

  - `"ce-claude-code-managed-settings-2026-10-06"`

  - `"ce-connectors-2026-09-16"`

  - `"ce-project-tags-2026-10-09"`

  - `"efs-2026-10-01"`

  - `"google-managed-data-controls-2026-09-01"`

  - `"mcp-client-2026-11-21"`

  - `"platform-efs-attestation-2026-11-05"`

  - `"resumption-2026-10-08"`

  - `"thinking-display-titles-2026-12-01"`

  - `"user-profiles-billing-2026-10-01"`

- `"anthropic-workspace-id": optional string`

  Selects the Workspace for this request. The value is a Workspace ID (for example, `wrkspc_011CZkZaBF1tNoB5wlCeusgy`).

  Only needed for credentials that can act on more than one Workspace. A credential that belongs to a specific Workspace may omit it; if sent, it must match that Workspace.
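
One way to apply these header rules is a small wrapper that always sends the version and beta headers and adds the Workspace header only when one is configured. This is a sketch: the function name `memory_api` and the variable `ANTHROPIC_WORKSPACE_ID` are hypothetical names chosen for illustration, and the remaining header values come from the example request on this page.

```bash
# memory_api is a hypothetical wrapper around curl; its arguments
# (URL and any extra options) are passed through unchanged.
memory_api() {
  # ANTHROPIC_WORKSPACE_ID is a hypothetical variable name. Append the
  # Workspace header only when it is set and non-empty.
  if [ -n "${ANTHROPIC_WORKSPACE_ID:-}" ]; then
    set -- "$@" -H "anthropic-workspace-id: $ANTHROPIC_WORKSPACE_ID"
  fi
  curl --silent --show-error \
    -H 'anthropic-version: 2026-10-21' \
    -H 'anthropic-beta: agent-memory-2026-07-22' \
    -H "Authorization: Bearer $ANTHROPIC_API_KEY" \
    "$@"
}
```

Call it as `memory_api "https://api.anthropic.com/v1/memory_stores/$MEMORY_STORE_ID/memory_versions"`. Leaving the variable unset suits a credential tied to a single Workspace, since it avoids sending a value that might not match.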

## Returns

- `data: optional array of BetaManagedAgentsMemoryVersion`

  One page of `memory_version` objects, ordered by `created_at` descending (newest first), with `id` breaking ties.

  - `type: "memory_version"`

  - `id: string`

    Unique identifier for this version (a `memver_...` value).

  - `created_at: string`

    When this version was written, in RFC 3339 format.

    format: date-time

  - `memory_id: string`

    The ID of the memory that this version belongs to (`mem_...`).

    The ID stays valid after the memory is deleted. Pass it as `memory_id` to [List Memory Versions](https://platform.claude.com/docs/en/api/beta/memory_stores/memory_versions/list?sdk=http) to get the memory's retained versions, including its `deleted` version while the lineage is retained.

  - `memory_store_id: string`

    ID of the memory store this version belongs to (a `memstore_...` value).

  - `operation: BetaManagedAgentsMemoryVersionOperation`

    The kind of mutation this version records: `created`, `modified`, or `deleted`.

    - `"created"`

      The memory was created. This is the first version in the memory's lineage.

    - `"modified"`

      The memory's `content`, `path`, or both were changed via update. Writes the agent makes through the filesystem mount also appear as `modified`.

    - `"deleted"`

      The memory was deleted. The `content`, `content_size_bytes`, and `content_sha256` fields are `null` on this version. The preceding version, while it is retained, records the deleted content's size and hash.

  - `content: optional string or null`

    The memory's UTF-8 text content as of this version. `null` when `view=basic`, when `operation` is `deleted`, or when `redacted_at` is set.

  - `content_sha256: optional string or null`

    Lowercase hex SHA-256 digest of `content` as of this version (64 characters). `null` when `redacted_at` is set or `operation` is `deleted`. Populated regardless of `view` otherwise.

  - `content_size_bytes: optional number or null`

    Size of `content` in bytes as of this version. `null` when `redacted_at` is set or `operation` is `deleted`. Populated regardless of `view` otherwise.

    format: int32

  - `created_by: optional BetaManagedAgentsActor`

    Who made this change to the memory, or `null` if the author wasn't recorded.

    Redacting the version doesn't change this field. A `session_actor` here is an agent that wrote through the store's mounted filesystem at `/mnt/memory/`. The version doesn't record the API key that created that session, so `created_by` identifies who made the change, not who is ultimately responsible for it.

    You can [retrieve the session](https://platform.claude.com/docs/en/api/beta/sessions/retrieve?sdk=http) to learn more about where the change came from.

    - `BetaManagedAgentsSessionActor object`

      An agent acting during a session, for example through the session's mounted filesystem. It names the session itself, not the user or API key that started the session.

      - `type: "session_actor"`

      - `session_id: string`

        ID of the session (a `sesn_...` value). Look up the session via [Retrieve a session](https://platform.claude.com/docs/en/api/beta/sessions/retrieve?sdk=http) for further provenance.

        minLength: 1

    - `BetaManagedAgentsAPIActor object`

      A direct caller of the public API, identified by the API key that authenticated the request.

      - `type: "api_actor"`

      - `api_key_id: string`

        ID of the API key (an `apikey_...` value). This identifies the key, not the secret.

        minLength: 1

    - `BetaManagedAgentsUserActor object`

      A human user, for example acting through the Anthropic Console.

      - `type: "user_actor"`

      - `user_id: string`

        ID of the user (a `user_...` value).

        minLength: 1

    - `BetaManagedAgentsServiceAccountActor object`

      A workload authenticated as a service account, for example via Workload Identity Federation.

      - `type: "service_account_actor"`

      - `service_account_id: string`

        ID of the service account (a `svac_...` value).

        minLength: 1

  - `path: optional string or null`

    The memory's path at the time of this write. `null` if and only if `redacted_at` is set.

  - `redacted_at: optional string or null`

    When the version was redacted, in RFC 3339 format, or `null` if it hasn't been redacted.

    When set, `content`, `path`, `content_size_bytes`, and `content_sha256` are `null`.

    See the [memory guide](https://platform.claude.com/docs/en/managed-agents/memory?sdk=http#redact-a-version) to learn more about redaction.

    format: date-time

  - `redacted_by: optional BetaManagedAgentsActor`

    Who redacted this version, or `null` if it has not been redacted. In practice, this is always an `api_actor`, `user_actor`, or `service_account_actor`, because agents cannot redact versions.

- `next_page: optional string or null`

  The value to pass as `page` to get the next page, or `null` if there are no more results.
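
A minimal sketch of paging through every version by feeding `next_page` back in as `page` until it is `null`. The helper name `list_all_versions` is hypothetical. To avoid extra dependencies it extracts the cursor with `sed`, which assumes the key and its value are on the same line and that the cursor contains no double quotes.

```bash
# list_all_versions is a hypothetical helper: it prints each page's JSON
# body in turn and stops when the response has no next_page string.
list_all_versions() {
  local page="" body
  while :; do
    # The ${page:+...} expansion omits `page` on the first request.
    # --fail makes curl exit non-zero on HTTP errors, ending the loop.
    body=$(curl --silent --show-error --fail --get \
      "https://api.anthropic.com/v1/memory_stores/$MEMORY_STORE_ID/memory_versions" \
      --data-urlencode 'limit=100' \
      ${page:+--data-urlencode "page=$page"} \
      -H 'anthropic-version: 2026-10-21' \
      -H 'anthropic-beta: agent-memory-2026-07-22' \
      -H "Authorization: Bearer $ANTHROPIC_API_KEY") || return 1
    printf '%s\n' "$body"
    # Assumption: key and value share a line and the cursor has no quotes.
    # A null next_page does not match, which leaves page empty.
    page=$(printf '%s\n' "$body" |
      sed -n 's/.*"next_page"[[:space:]]*:[[:space:]]*"\([^"]*\)".*/\1/p')
    [ -n "$page" ] || break
  done
}
```

The cursor is URL-encoded because it can contain characters such as `=`, as in the example response. If `jq` is available, `jq -r '.next_page // empty'` is a sturdier way to read it.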

## Example

```bash
curl "https://api.anthropic.com/v1/memory_stores/$MEMORY_STORE_ID/memory_versions" \
    -H 'anthropic-version: 2026-10-21' \
    -H 'anthropic-beta: agent-memory-2026-07-22' \
    -H "Authorization: Bearer $ANTHROPIC_API_KEY"
```

### Response (200)

```json
{
  "data": [
    {
      "id": "memver_011CZkZBJq5dWxk9fVLNcPht",
      "created_at": "2026-03-15T10:00:00Z",
      "memory_id": "mem_011CZkZ9X2dpNyB6YbtxvB6e",
      "memory_store_id": "memstore_01Wf3kQ8tZxB2mVr7HcJ4aNd",
      "operation": "created",
      "type": "memory_version",
      "content": null,
      "content_sha256": "ba7936d94c84d948a2232088f78228f175df6a8353b2d5bc9228eee5794a0024",
      "content_size_bytes": 28,
      "created_by": {
        "session_id": "sesn_011CZkZAtmR3yMPDzynEDxu7",
        "type": "session_actor"
      },
      "path": "/preferences/formatting.md",
      "redacted_at": null,
      "redacted_by": {
        "session_id": "x",
        "type": "session_actor"
      }
    }
  ],
  "next_page": "page_MjAyNS0wNS0xNFQwMDowMDowMFo="
}
```
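
The response above uses the `basic` view, so `content` is `null`, but `content_size_bytes` and `content_sha256` are enough to check whether a local copy matches a version. The following is a sketch: `matches_version` is a hypothetical helper, and it needs `sha256sum` (GNU coreutils) installed.

```bash
# matches_version is a hypothetical helper: it succeeds when a local file
# has the size and SHA-256 digest reported for a memory version.
# Both fields describe `content`, the memory's UTF-8 text.
matches_version() {
  local file="$1" expected_size="$2" expected_sha="$3" size sha
  # Deleted and redacted versions report null, so nothing can match them.
  [ "$expected_sha" != "null" ] || return 1
  # Compare sizes first to skip hashing when they already differ.
  size=$(wc -c < "$file") || return 1
  [ "$size" -eq "$expected_size" ] || return 1
  # sha256sum prints lowercase hex, matching the content_sha256 format.
  sha=$(sha256sum < "$file" | cut -d ' ' -f 1)
  [ "$sha" = "$expected_sha" ]
}
```

A sync client could call `matches_version FILE SIZE SHA256` for the newest version of each memory and request `view=full` only when the check fails.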

## Example (Claude Platform on AWS)

```bash
curl "https://aws-external-anthropic.$AWS_REGION.api.aws/v1/memory_stores/$MEMORY_STORE_ID/memory_versions" \
    -H 'anthropic-version: 2026-10-21' \
    -H 'anthropic-beta: agent-memory-2026-07-22' \
    --aws-sigv4 "aws:amz:$AWS_REGION:aws-external-anthropic" \
    --user "$AWS_ACCESS_KEY_ID:$AWS_SECRET_ACCESS_KEY" \
    -H "x-amz-security-token: $AWS_SESSION_TOKEN" \
    -H "anthropic-workspace-id: $ANTHROPIC_AWS_WORKSPACE_ID"
```

## Example (Google Cloud, Anthropic managed)

```bash
curl "https://claude.googleapis.com/v1/projects/$ANTHROPIC_GOOGLE_CLOUD_PROJECT/locations/global/workspaces/$ANTHROPIC_GOOGLE_CLOUD_WORKSPACE_ID/invoke/v1/memory_stores/$MEMORY_STORE_ID/memory_versions" \
    -H 'anthropic-version: 2026-10-21' \
    -H 'anthropic-beta: agent-memory-2026-07-22' \
    -H "Authorization: Bearer $(gcloud auth application-default print-access-token)"
```