---
title: List Message Batches
url: https://platform.claude.com/docs/en/api/beta/messages/batches/list
---

# List Message Batches

**GET** `/v1/messages/batches`

List all Message Batches within a Workspace. Most recently created batches are returned first.

Learn more about the Message Batches API in our [user guide](https://platform.claude.com/docs/en/build-with-claude/batch-processing?sdk=http).

## Query parameters

- `after_id: optional string`

  ID of the object to use as a cursor for pagination. When provided, returns the page of results immediately after this object.

- `before_id: optional string`

  ID of the object to use as a cursor for pagination. When provided, returns the page of results immediately before this object.

- `limit: optional number`

  Number of items to return per page.

  Defaults to `20`. Ranges from `1` to `1000`.

  default: 20, minimum: 1, maximum: 1000
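
The following is a minimal sketch of how these parameters combine into a single-page request. The function name `list_batches_page` and the client-side range check are hypothetical additions for illustration; the URL and headers match the `curl` example on this page.

```bash
# Hypothetical helper: fetch one page of Message Batches.
# Usage: list_batches_page [LIMIT] [after_id|before_id CURSOR_ID]
list_batches_page() {
  local limit="${1:-20}" direction="${2:-}" cursor="${3:-}"

  # Reject values outside the documented range before calling the API.
  case "$limit" in
    *[!0-9]*) echo "limit must be an integer" >&2; return 2 ;;
  esac
  if [ "$limit" -lt 1 ] || [ "$limit" -gt 1000 ]; then
    echo "limit must be between 1 and 1000" >&2
    return 2
  fi

  # Build the query arguments; add the cursor only when one was given.
  set -- --data-urlencode "limit=$limit"
  if [ -n "$cursor" ]; then
    set -- "$@" --data-urlencode "$direction=$cursor"
  fi

  # -G appends the encoded data to the URL as a query string.
  curl -sS -G https://api.anthropic.com/v1/messages/batches "$@" \
      -H 'anthropic-version: 2026-10-21' \
      -H "Authorization: Bearer $ANTHROPIC_API_KEY"
}
```

For example, `list_batches_page 5 after_id msgbatch_013Zva2CMHLNnXjNJJKqJ2EF` requests up to five batches that follow that ID. The cursor is URL-encoded because the format of IDs may change over time.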

## Headers

- `"anthropic-version": optional string`

  The version of the Claude API you want to use.

  Read more in our [versioning guide and version history](https://platform.claude.com/docs/en/api/versioning?sdk=http).

- `"anthropic-beta": optional array of AnthropicBeta`

  Optional header that specifies one or more beta versions to use.

  - `string`

  - `"computer-use-2024-10-22"`

  - `"computer-use-2025-01-24"`

  - `"output-128k-2025-02-19"`

  - `"mcp-client-2025-04-04"`

  - `"mcp-client-2025-11-20"`

  - `"dev-full-thinking-2025-05-14"`

  - `"interleaved-thinking-2025-05-14"`

  - `"code-execution-2025-05-22"`

  - `"context-1m-2025-08-07"`

  - `"context-management-2025-06-27"`

  - `"model-context-window-exceeded-2025-08-26"`

  - `"fast-mode-2026-02-01"`

  - `"output-300k-2026-03-24"`

  - `"user-profiles-2026-03-24"`

  - `"user-profiles-2026-08-18"`

  - `"user-profiles-2026-09-04"`

  - `"advisor-tool-2026-03-01"`

  - `"managed-agents-2026-04-01"`

  - `"dreaming-2026-04-21"`

  - `"thinking-token-count-2026-05-13"`

  - `"server-side-fallback-2026-06-01"`

  - `"server-side-fallback-2026-07-01"`

  - `"fallback-credit-2026-06-01"`

  - `"fallback-credit-2026-07-01"`

  - `"agent-memory-2026-07-22"`

  - `"mid-conversation-tool-changes-2026-07-01"`

  - `"compact-2026-01-12"`

  - `"computer-use-2025-11-24"`

  - `"mcp-tunnels-2026-06-22"`

  - `"structured-outputs-2025-11-13"`

  - `"task-budgets-2026-03-13"`

  - `"thinking-display-updates-2026-08-18"`

  - `"mid-conversation-output-config-2026-07-01"`

  - `"thinking-binding-controls-2026-08-01"`

  - `"mid-conversation-system-clear-at-2026-08-21"`

  - `"compact-2026-09-04"`

  - `"inline-tools-2026-09-15"`

  - `"mcp-client-2026-09-15"`

  - `"ce-plugins-2026-09-01"`

  - `"spend-limit-reads-2026-09-26"`

  - `"telemetry-destinations-2026-08-11"`

  - `"webhooks-2026-10-07"`

  - `"admin-user-sign-out-2026-10-08"`

  - `"message-threads-2026-08-12"`

  - `"analytics-usage-cost-2026-08-24"`

  - `"experimental-claude-tag-2026-10-21"`

  - `"admin-ip-allowlist-2026-10-22"`

  - `"ce-claude-code-managed-settings-2026-10-06"`

  - `"ce-connectors-2026-09-16"`

  - `"ce-project-tags-2026-10-09"`

  - `"efs-2026-10-01"`

  - `"google-managed-data-controls-2026-09-01"`

  - `"mcp-client-2026-11-21"`

  - `"platform-efs-attestation-2026-11-05"`

  - `"resumption-2026-10-08"`

  - `"thinking-display-titles-2026-12-01"`

  - `"user-profiles-billing-2026-10-01"`

- `"anthropic-workspace-id": optional string`

  Optional header to select the Workspace for this request. The value is a Workspace ID (for example, `wrkspc_011CZkZaBF1tNoB5wlCeusgy`).

  This header is needed only for credentials that can act on more than one Workspace. A credential that belongs to a specific Workspace may omit the header; if it is sent, its value must match that Workspace.
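
One way to send the optional headers only when they apply is sketched here. It assumes that several beta values can be joined with commas in a single `anthropic-beta` header; the function name `list_batches_with_headers` and the variable `WORKSPACE_ID` are hypothetical.

```bash
# Hypothetical helper: list batches, passing zero or more beta names as arguments.
list_batches_with_headers() {
  local betas
  # Assumption: multiple beta values are comma-separated in one header.
  betas=$(printf '%s,' "$@")
  betas=${betas%,}

  set -- -H 'anthropic-version: 2026-10-21' \
         -H "Authorization: Bearer $ANTHROPIC_API_KEY"

  if [ -n "$betas" ]; then
    set -- "$@" -H "anthropic-beta: $betas"
  fi

  # WORKSPACE_ID is a hypothetical variable; leave it unset for
  # credentials that belong to a single Workspace.
  if [ -n "${WORKSPACE_ID:-}" ]; then
    set -- "$@" -H "anthropic-workspace-id: $WORKSPACE_ID"
  fi

  curl -sS https://api.anthropic.com/v1/messages/batches "$@"
}
```

Called with no arguments and `WORKSPACE_ID` unset, the function sends only the version and authorization headers.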

## Returns

- `data: array of BetaMessageBatch`

  - `type: "message_batch"`

    Object type.

    For Message Batches, this is always `"message_batch"`.

    default: message_batch

  - `id: string`

    Unique object identifier.

    The format and length of IDs may change over time.

  - `archived_at: string or null`

    RFC 3339 datetime string representing the time at which the Message Batch was archived and its results became unavailable.

    format: date-time

  - `cancel_initiated_at: string or null`

    RFC 3339 datetime string representing the time at which cancellation was initiated for the Message Batch. Specified only if cancellation was initiated.

    format: date-time

  - `created_at: string`

    RFC 3339 datetime string representing the time at which the Message Batch was created.

    format: date-time

  - `ended_at: string or null`

    RFC 3339 datetime string representing the time at which processing for the Message Batch ended. Specified only once processing ends.

    Processing ends when every request in a Message Batch has succeeded, errored, been canceled, or expired.

    format: date-time

  - `expires_at: string`

    RFC 3339 datetime string representing the time at which the Message Batch will expire and end processing, which is 24 hours after creation.

    format: date-time

  - `processing_status: "in_progress" or "canceling" or "ended"`

    Processing status of the Message Batch.

    - `"in_progress"`

    - `"canceling"`

    - `"ended"`

  - `request_counts: BetaMessageBatchRequestCounts`

    Tallies requests within the Message Batch, categorized by their status.

    Requests start as `processing` and move to one of the other statuses only once processing of the entire batch ends. The sum of all values always matches the total number of requests in the batch.

    - `canceled: number`

      Number of requests in the Message Batch that have been canceled.

      This is zero until processing of the entire Message Batch has ended.

      default: 0

    - `errored: number`

      Number of requests in the Message Batch that encountered an error.

      This is zero until processing of the entire Message Batch has ended.

      default: 0

    - `expired: number`

      Number of requests in the Message Batch that have expired.

      This is zero until processing of the entire Message Batch has ended.

      default: 0

    - `processing: number`

      Number of requests in the Message Batch that are still processing.

      default: 0

    - `succeeded: number`

      Number of requests in the Message Batch that have completed successfully.

      This is zero until processing of the entire Message Batch has ended.

      default: 0

  - `results_url: string or null`

    URL to a `.jsonl` file containing the results of the Message Batch requests. Specified only once processing ends.

    Results in the file are not guaranteed to be in the same order as requests. Use the `custom_id` field to match results to requests.

- `first_id: string or null`

  First ID in the `data` list. Pass it as `before_id` to fetch the previous page.

- `has_more: boolean`

  Indicates whether more results exist in the requested page direction.

- `last_id: string or null`

  Last ID in the `data` list. Pass it as `after_id` to fetch the next page.
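
Together, `has_more` and `last_id` drive forward pagination. A minimal sketch, assuming `jq` is installed; the function name `list_all_batch_ids` and the page size of 100 are hypothetical choices.

```bash
# Hypothetical helper: print the ID of every batch, newest first.
# Assumption: jq is available for JSON parsing.
list_all_batch_ids() {
  local page cursor=""
  while :; do
    # The first request has no cursor; later ones resume after the last ID seen.
    set -- --data-urlencode "limit=100"
    if [ -n "$cursor" ]; then
      set -- "$@" --data-urlencode "after_id=$cursor"
    fi

    # --fail makes curl exit non-zero on HTTP errors, which ends the loop.
    page=$(curl -sS --fail -G https://api.anthropic.com/v1/messages/batches "$@" \
        -H 'anthropic-version: 2026-10-21' \
        -H "Authorization: Bearer $ANTHROPIC_API_KEY") || return 1

    printf '%s' "$page" | jq -r '.data[].id'

    # Stop when there are no more pages, or when last_id is null.
    [ "$(printf '%s' "$page" | jq -r '.has_more')" = "true" ] || break
    cursor=$(printf '%s' "$page" | jq -r '.last_id // empty')
    [ -n "$cursor" ] || break
  done
}
```

Paging in the opposite direction follows the same pattern with `first_id` passed as `before_id`.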

## Errors

In addition to the general [HTTP errors](https://platform.claude.com/docs/en/api/errors?sdk=http) that any method can return, this method can return the codes below.

Each code is the value of `error.details.error_code` in the response body.

- `claude_code_key_creator_not_member` (HTTP status 400)

  The API key belongs to the Claude Code workspace, and the user who created it is no longer a member of the organization or of that workspace.

- `organization_on_hold` (HTTP status 400)

  Anthropic has disabled the organization for trust and safety reasons. An organization disabled for any other reason, such as billing, does not get this code. `appeal_url`, when present, is where the organization can appeal.
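
Because both codes share HTTP status 400, a client has to read the response body to tell them apart. This sketch assumes `jq` is installed; the function name `explain_list_error` and its messages are hypothetical.

```bash
# Hypothetical helper: read an error response body on stdin and describe it.
explain_list_error() {
  local body code
  body=$(cat)
  code=$(printf '%s' "$body" | jq -r '.error.details.error_code // empty')

  case "$code" in
    claude_code_key_creator_not_member)
      echo "The key's creator is no longer a member of the organization or workspace."
      ;;
    organization_on_hold)
      echo "The organization is on hold."
      ;;
    *)
      # No code, or a code not listed on this page.
      echo "Unrecognized error; see the general HTTP errors."
      ;;
  esac
}
```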

## Example

```bash
# List the first page of batches (up to the default limit of 20).
curl https://api.anthropic.com/v1/messages/batches \
    -H 'anthropic-version: 2026-10-21' \
    -H "Authorization: Bearer $ANTHROPIC_API_KEY"
```

### Response (200)

```json
{
  "data": [
    {
      "id": "msgbatch_013Zva2CMHLNnXjNJJKqJ2EF",
      "archived_at": "2024-08-20T18:37:24.100435Z",
      "cancel_initiated_at": "2024-08-20T18:37:24.100435Z",
      "created_at": "2024-08-20T18:37:24.100435Z",
      "ended_at": "2024-08-20T18:37:24.100435Z",
      "expires_at": "2024-08-20T18:37:24.100435Z",
      "processing_status": "in_progress",
      "request_counts": {
        "canceled": 10,
        "errored": 30,
        "expired": 10,
        "processing": 100,
        "succeeded": 50
      },
      "results_url": "https://api.anthropic.com/v1/messages/batches/msgbatch_013Zva2CMHLNnXjNJJKqJ2EF/results",
      "type": "message_batch"
    }
  ],
  "first_id": "first_id",
  "has_more": true,
  "last_id": "last_id"
}
```
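
A response in this shape can be reduced to one line per batch, and a downloaded results file can be searched by `custom_id` rather than by position. A minimal sketch, assuming `jq` is installed and that `custom_id` is a top-level field on each `.jsonl` line; both function names are hypothetical.

```bash
# Hypothetical helper: read a list response on stdin and print, tab-separated,
# each batch's ID, status, total request count, and results URL ("-" if null).
summarize_batches() {
  # The values of request_counts always sum to the total number of requests.
  jq -r '.data[]
    | [.id, .processing_status, ([.request_counts[]] | add), (.results_url // "-")]
    | @tsv'
}

# Hypothetical helper: read a .jsonl results file on stdin and print the
# line whose custom_id matches the first argument.
# Assumption: custom_id is a top-level field on each line.
result_for() {
  jq -c --arg id "$1" 'select(.custom_id == $id)'
}
```

For the sample response above, `summarize_batches` reports a total of 200 requests.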

## Example (Claude Platform on AWS)

```bash
# Sign the request with AWS SigV4; the session token header applies to temporary credentials.
curl "https://aws-external-anthropic.$AWS_REGION.api.aws/v1/messages/batches" \
    -H 'anthropic-version: 2026-10-21' \
    --aws-sigv4 "aws:amz:$AWS_REGION:aws-external-anthropic" \
    --user "$AWS_ACCESS_KEY_ID:$AWS_SECRET_ACCESS_KEY" \
    -H "x-amz-security-token: $AWS_SESSION_TOKEN" \
    -H "anthropic-workspace-id: $ANTHROPIC_AWS_WORKSPACE_ID"
```

## Example (Google Cloud, Anthropic managed)

```bash
# Authenticate with an Application Default Credentials access token from gcloud.
curl "https://claude.googleapis.com/v1/projects/$ANTHROPIC_GOOGLE_CLOUD_PROJECT/locations/global/workspaces/$ANTHROPIC_GOOGLE_CLOUD_WORKSPACE_ID/invoke/v1/messages/batches" \
    -H 'anthropic-version: 2026-10-21' \
    -H "Authorization: Bearer $(gcloud auth application-default print-access-token)"
```