---
title: List Models
url: https://platform.claude.com/docs/en/api/beta/models/list
---

# List Models

**GET** `/v1/models`

List available models.

Use the response to determine which models are available through the API. More recently released models are listed first.
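
Because newer models are listed first, the first match in a response is the most recent one. The sketch below uses that ordering to pick the newest active model in a given line. The helper name `newest_in_line` is hypothetical, and the sketch assumes `jq` is installed.

```bash
# Hypothetical helper: print the ID of the newest active model in a line.
# Reads a List Models response on stdin. Assumes jq is installed.
newest_in_line() {
  # Newer models come first, so the first match is the most recent release.
  jq -r --arg line "$1" \
    'first(.data[] | select(.line == $line and .lifecycle == "active") | .id)'
}

# Usage:
#   curl -sS https://api.anthropic.com/v1/models \
#       -H 'anthropic-version: 2026-10-21' \
#       -H "Authorization: Bearer $ANTHROPIC_API_KEY" | newest_in_line opus
```

The helper inspects only the page it receives and prints nothing when that page has no match.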

## Query parameters

- `after_id: optional string`

  ID of the object to use as a cursor for pagination. When provided, returns the page of results immediately after this object.

- `before_id: optional string`

  ID of the object to use as a cursor for pagination. When provided, returns the page of results immediately before this object.

- `"lifecycle[]": optional array of "active" or "deprecated" or "retired"`

  Filter the list to models in any of the given lifecycle stages (`active`, `deprecated`, or `retired`). Accepts up to 3 values. When omitted, the list contains `active` and `deprecated` models; `retired` models appear only when `retired` is requested explicitly.

  maxItems: 3

  - `"active"`

  - `"deprecated"`

  - `"retired"`

- `limit: optional number`

  Number of items to return per page.

  Defaults to `20`. Ranges from `1` to `1000`.

  default: 20, minimum: 1, maximum: 1000
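
As a minimal sketch, `limit` and `lifecycle[]` can be combined in one request. The helper name `list_models` is hypothetical, and the sketch assumes that multiple lifecycle stages are sent by repeating the `lifecycle[]` key.

```bash
# Hypothetical helper: list_models LIMIT [STAGE...]
list_models() {
  local limit="$1"
  shift
  local args=(--data-urlencode "limit=$limit")
  local stage
  for stage in "$@"; do
    # Assumption: one lifecycle[] key per value. %5B%5D is the encoded "[]".
    args+=(--data-urlencode "lifecycle%5B%5D=$stage")
  done
  # -G moves the --data-urlencode pairs into the query string of a GET request.
  curl -sS -G https://api.anthropic.com/v1/models "${args[@]}" \
      -H 'anthropic-version: 2026-10-21' \
      -H "Authorization: Bearer $ANTHROPIC_API_KEY"
}

# Usage: request up to 50 deprecated or retired models.
#   list_models 50 deprecated retired
```

Calling `list_models 50` with no stages sends no `lifecycle[]` key, so the default of `active` and `deprecated` models applies.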

## Headers

- `"anthropic-version": optional string`

  The version of the Claude API you want to use.

  Read more about [versioning and the version history](https://platform.claude.com/docs/en/api/versioning?sdk=http).

- `"anthropic-beta": optional array of AnthropicBeta`

  Optional header that specifies one or more beta versions to use.

  - `string`

  - `"computer-use-2024-10-22"`

  - `"computer-use-2025-01-24"`

  - `"output-128k-2025-02-19"`

  - `"mcp-client-2025-04-04"`

  - `"mcp-client-2025-11-20"`

  - `"dev-full-thinking-2025-05-14"`

  - `"interleaved-thinking-2025-05-14"`

  - `"code-execution-2025-05-22"`

  - `"context-1m-2025-08-07"`

  - `"context-management-2025-06-27"`

  - `"model-context-window-exceeded-2025-08-26"`

  - `"fast-mode-2026-02-01"`

  - `"output-300k-2026-03-24"`

  - `"user-profiles-2026-03-24"`

  - `"user-profiles-2026-08-18"`

  - `"user-profiles-2026-09-04"`

  - `"advisor-tool-2026-03-01"`

  - `"managed-agents-2026-04-01"`

  - `"dreaming-2026-04-21"`

  - `"thinking-token-count-2026-05-13"`

  - `"server-side-fallback-2026-06-01"`

  - `"server-side-fallback-2026-07-01"`

  - `"fallback-credit-2026-06-01"`

  - `"fallback-credit-2026-07-01"`

  - `"agent-memory-2026-07-22"`

  - `"mid-conversation-tool-changes-2026-07-01"`

  - `"compact-2026-01-12"`

  - `"computer-use-2025-11-24"`

  - `"mcp-tunnels-2026-06-22"`

  - `"structured-outputs-2025-11-13"`

  - `"task-budgets-2026-03-13"`

  - `"thinking-display-updates-2026-08-18"`

  - `"mid-conversation-output-config-2026-07-01"`

  - `"thinking-binding-controls-2026-08-01"`

  - `"mid-conversation-system-clear-at-2026-08-21"`

  - `"compact-2026-09-04"`

  - `"inline-tools-2026-09-15"`

  - `"mcp-client-2026-09-15"`

  - `"ce-plugins-2026-09-01"`

  - `"spend-limit-reads-2026-09-26"`

  - `"telemetry-destinations-2026-08-11"`

  - `"webhooks-2026-10-07"`

  - `"admin-user-sign-out-2026-10-08"`

  - `"message-threads-2026-08-12"`

  - `"analytics-usage-cost-2026-08-24"`

  - `"experimental-claude-tag-2026-10-21"`

  - `"admin-ip-allowlist-2026-10-22"`

  - `"ce-claude-code-managed-settings-2026-10-06"`

  - `"ce-connectors-2026-09-16"`

  - `"ce-project-tags-2026-10-09"`

  - `"efs-2026-10-01"`

  - `"google-managed-data-controls-2026-09-01"`

  - `"mcp-client-2026-11-21"`

  - `"platform-efs-attestation-2026-11-05"`

  - `"resumption-2026-10-08"`

  - `"thinking-display-titles-2026-12-01"`

  - `"user-profiles-billing-2026-10-01"`

- `"anthropic-workspace-id": optional string`

  Optional header to select the Workspace for this request. The value is a Workspace ID (for example, `wrkspc_011CZkZaBF1tNoB5wlCeusgy`).

  Only needed for credentials that can act on more than one Workspace. A credential that belongs to a specific Workspace may omit it; if sent, it must match that Workspace.
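
The optional headers can be attached only when they are needed, as in this sketch. The helper name `list_models_with_headers` and the variable `ANTHROPIC_WORKSPACE_ID` are hypothetical, and the sketch assumes multiple betas are sent as one comma-separated `anthropic-beta` value.

```bash
# Hypothetical helper: list_models_with_headers [BETA...]
list_models_with_headers() {
  local headers=(
    -H 'anthropic-version: 2026-10-21'
    -H "Authorization: Bearer $ANTHROPIC_API_KEY"
  )
  if [ "$#" -gt 0 ]; then
    # Assumption: multiple betas are joined with commas in a single header.
    headers+=(-H "anthropic-beta: $(IFS=,; printf '%s' "$*")")
  fi
  # ANTHROPIC_WORKSPACE_ID is a hypothetical variable name; the header is
  # skipped when it is unset or empty.
  if [ -n "${ANTHROPIC_WORKSPACE_ID:-}" ]; then
    headers+=(-H "anthropic-workspace-id: $ANTHROPIC_WORKSPACE_ID")
  fi
  curl -sS https://api.anthropic.com/v1/models "${headers[@]}"
}

# Usage:
#   list_models_with_headers context-management-2025-06-27 compact-2026-01-12
```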

## Returns

- `data: array of BetaModelInfo`

  - `type: "model"`

    Object type.

    For Models, this is always `"model"`.

    default: model

  - `id: string`

    Unique model identifier.

  - `allowed_fallback_models: array of string or null`

    Model IDs this model accepts as `fallbacks[i].model` on the Messages API. An empty list means the `fallbacks` parameter is not supported when this model is the primary model.

  - `capabilities: BetaModelCapabilities or null`

    Object mapping capability names to their support details. Keys are always present for all known capabilities.

    - `async_tools: BetaCapabilitySupport`

      Whether the model accepts async tools: the `wait_20261101` tool, a `tool_result` whose `status` is `running`, and later results for the same tool call. When `supported` is false, a request that uses any of them gets a 400 from this model.

      - `supported: boolean`

        Whether this capability is supported by the model.

    - `batch: BetaCapabilitySupport`

      Whether the model supports the Batch API.

    - `citations: BetaCapabilitySupport`

      Whether the model supports citation generation.

    - `code_execution: BetaCapabilitySupport`

      Whether code that the model runs in the code execution tool can call the request's other tools, as in programmatic tool calling and dynamic filtering for web search and web fetch. Support for the code execution tool itself is in `server_tools.code_execution`.

    - `compaction: BetaCompactionCapability or null`

      Server-side compaction support (the top-level `compaction` parameter) and the accepted `compaction.type` values.

      - `summarize: BetaCapabilitySupport`

        Whether the `summarize` compaction type is supported.

      - `supported: boolean`

        Whether this capability is supported by the model.

    - `context_management: BetaContextManagementCapability`

      Context management support and available strategies.

      - `clear_thinking_20251015: BetaCapabilitySupport or null`

        Whether the `clear_thinking_20251015` strategy is supported.

      - `clear_tool_uses_20250919: BetaCapabilitySupport or null`

        Whether the `clear_tool_uses_20250919` strategy is supported.

      - `compact_20260112: BetaCapabilitySupport or null`

        Whether the `compact_20260112` strategy is supported.

      - `supported: boolean`

        Whether this capability is supported by the model.

    - `effort: BetaEffortCapability`

      Effort (`reasoning_effort`) support and available levels.

      - `high: BetaCapabilitySupport`

        Whether the model supports the `high` effort level.

      - `low: BetaCapabilitySupport`

        Whether the model supports the `low` effort level.

      - `max: BetaCapabilitySupport`

        Whether the model supports the `max` effort level.

      - `medium: BetaCapabilitySupport`

        Whether the model supports the `medium` effort level.

      - `supported: boolean`

        Whether this capability is supported by the model.

      - `xhigh: BetaCapabilitySupport or null`

        Whether the model supports the `xhigh` effort level.

    - `image_input: BetaCapabilitySupport`

      Whether the model accepts image content blocks.

    - `pdf_input: BetaCapabilitySupport`

      Whether the model accepts PDF content blocks.

    - `server_tools: BetaServerToolsCapability`

      Whether this model supports the web search and code execution server tools. `supported` is true when the model supports at least one of the tools. A supported tool can still be rejected for your organization, for example when an admin has turned web search off.

      - `code_execution: BetaCapabilitySupport`

        Whether the model supports the code execution tool: true when the model supports at least one version of the tool, not necessarily every version.

      - `supported: boolean`

        Whether this capability is supported by the model.

      - `web_search: BetaCapabilitySupport`

        Whether the model supports the web search tool: true when the model supports at least one version of the tool, not necessarily every version.

    - `structured_outputs: BetaCapabilitySupport`

      Whether the model supports structured outputs (JSON mode and strict tool schemas).

    - `thinking: BetaThinkingCapability`

      Thinking capability and supported type configurations.

      - `supported: boolean`

        Whether this capability is supported by the model.

      - `types: BetaThinkingTypes`

        Supported thinking type configurations.

        - `adaptive: BetaCapabilitySupport`

          Whether the model accepts thinking with type `adaptive` (the model decides whether and how much to think).

        - `between_tools: BetaCapabilitySupport`

          Whether the model accepts thinking with type `between_tools` (thinking is turned off, and any short progress updates the model writes between tool calls come back as thinking blocks). False exactly when the model rejects this type with a 400. A request that sends `between_tools` can still be rejected for another reason, such as an effort level the model does not allow with thinking off.

        - `disabled: BetaCapabilitySupport`

          Whether the model accepts thinking with type `disabled` (thinking is turned off). False exactly when the model rejects this type with a 400. True for a model that does not support thinking. A request that sends `disabled` can still be rejected for another reason, such as an effort level the model does not allow with thinking off.

        - `enabled: BetaCapabilitySupport`

          Whether the model accepts thinking with type `enabled` (extended thinking with a caller-set `budget_tokens`).

  - `created_at: string`

    RFC 3339 datetime string representing when the model was released. May be set to an epoch value if the release date is unknown.

    format: date-time

  - `deprecated_at: string or null`

    RFC 3339 datetime string representing the time of the model's most recent deprecation. Populated for `deprecated` and `retired` models; `null` while the model is `active`.

    format: date-time

  - `display_name: string`

    A human-readable name for the model.

  - `lifecycle: "active" or "deprecated" or "retired"`

    The model's current lifecycle stage.

    - `active`: The model is available for use, open to new adopters, and not scheduled for retirement.
    - `deprecated`: The model remains callable for organizations with existing access, but is headed for retirement and closed to new adopters.
    - `retired`: The model is no longer available for use; inference requests naming it fail. It remains in the catalog as the historical record of its retirement.

    default: active

    - `"active"`

    - `"deprecated"`

    - `"retired"`

  - `line: BetaModelLine or null`

    The model line this model belongs to, such as `opus` for both Claude Opus 4.5 and Claude Opus 4.6. More lines may be added. `null` when the model belongs to no line; do not infer a line from the `id`.

    - `"haiku"`

    - `"sonnet"`

    - `"opus"`

    - `"fable"`

    - `"mythos"`

  - `max_input_tokens: number or null`

    Maximum input context window size in tokens for this model.

  - `max_tokens: number or null`

    Maximum value for the `max_tokens` parameter when using this model.

  - `retires_at: string or null`

    RFC 3339 datetime string representing the model's currently scheduled retirement date. The schedule can be revised until retirement occurs; `null` while the model is `active` or while no retirement is scheduled. A past date on a `deprecated` model means retirement is overdue, not that it has occurred: `lifecycle` is the retirement signal.

    format: date-time

- `first_id: string or null`

  First ID in the `data` list. Can be used as the `before_id` for the previous page.

- `has_more: boolean`

  Indicates whether more results exist in the requested page direction.

- `last_id: string or null`

  Last ID in the `data` list. Can be used as the `after_id` for the next page.
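
Together, `has_more` and `last_id` drive forward pagination: pass `last_id` as `after_id` until `has_more` is `false`. A minimal sketch follows; the helper name `list_all_model_ids` is hypothetical, and `jq` is assumed to be installed.

```bash
# Hypothetical helper: print every model ID, one per line, across all pages.
# Assumes jq is installed.
list_all_model_ids() {
  local page args after_id=""
  while :; do
    args=(--data-urlencode "limit=1000")
    # The first request has no cursor; later requests continue after last_id.
    if [ -n "$after_id" ]; then
      args+=(--data-urlencode "after_id=$after_id")
    fi
    # -f makes curl exit non-zero on an HTTP error status.
    page=$(curl -fsS -G https://api.anthropic.com/v1/models "${args[@]}" \
        -H 'anthropic-version: 2026-10-21' \
        -H "Authorization: Bearer $ANTHROPIC_API_KEY") || return 1

    jq -r '.data[].id' <<< "$page"

    [ "$(jq -r '.has_more' <<< "$page")" = "true" ] || break
    # last_id is nullable, so stop if there is no cursor to follow.
    after_id=$(jq -r '.last_id // empty' <<< "$page")
    [ -n "$after_id" ] || break
  done
}
```

To page backward, use `first_id` with `before_id` in the same loop.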
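
Because `lifecycle` is the retirement signal, a status check should read it before looking at `retires_at`. The sketch below shows one way to do that. The helper name `retirement_report` and its status labels are hypothetical; it assumes `jq` is installed and that timestamps are in UTC, as in the example response.

```bash
# Hypothetical helper: retirement_report [NOW]
# Reads a List Models response on stdin and prints "id<TAB>status" per model.
# Assumes jq is installed; the status labels are illustrative.
retirement_report() {
  local now="${1:-$(date -u +%Y-%m-%dT%H:%M:%SZ)}"
  jq -r --arg now "$now" '
    .data[]
    | [.id, (
        # lifecycle decides whether a model is retired, not retires_at.
        if .lifecycle == "retired" then "retired"
        elif .lifecycle == "active" then "active"
        elif .retires_at == null then "deprecated, no retirement scheduled"
        # Assumption: UTC timestamps, so comparing up to seconds as text works.
        elif .retires_at[0:19] < $now[0:19] then "deprecated, retirement overdue"
        else "deprecated, retires " + .retires_at
        end)]
    | @tsv'
}
```

Retired models appear in the report only when the request includes `retired` in `lifecycle[]`.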

## Errors

Any method can also return the general [HTTP errors](https://platform.claude.com/docs/en/api/errors?sdk=http).

Each code below is the value of `error.details.error_code` in the response body.

- `claude_code_key_creator_not_member` (HTTP status 400)

  The API key belongs to the Claude Code workspace, and the user who created it is no longer a member of the organization or of that workspace.

- `organization_on_hold` (HTTP status 400)

  Anthropic has disabled the organization for trust and safety reasons. An organization disabled for any other reason, such as billing, does not get this code. `appeal_url`, when present, is where the organization can appeal.
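
Both codes use HTTP status 400, so a client has to read `error.details.error_code` to tell them apart. A minimal sketch follows. The helper name `explain_error` and its messages are hypothetical, and `jq` is assumed to be installed.

```bash
# Hypothetical helper: read an error response body on stdin and describe it.
# Assumes jq is installed.
explain_error() {
  local body code
  body=$(cat)
  code=$(jq -r '.error.details.error_code // empty' <<< "$body")
  case "$code" in
    claude_code_key_creator_not_member)
      echo "The key creator is no longer a member of the organization or workspace."
      ;;
    organization_on_hold)
      echo "The organization is on hold."
      ;;
    *)
      # No endpoint-specific code matched; treat it as a general HTTP error.
      echo "General error."
      ;;
  esac
}
```

Fetch the response without curl's `-f` flag when using this helper, because `-f` discards the body of an error response.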

## Example

```bash
curl https://api.anthropic.com/v1/models \
    -H 'anthropic-version: 2026-10-21' \
    -H "Authorization: Bearer $ANTHROPIC_API_KEY"
```

### Response (200)

```json
{
  "data": [
    {
      "id": "claude-opus-5-5",
      "allowed_fallback_models": [
        "string"
      ],
      "capabilities": {
        "async_tools": {
          "supported": true
        },
        "batch": {
          "supported": true
        },
        "citations": {
          "supported": true
        },
        "code_execution": {
          "supported": true
        },
        "compaction": {
          "summarize": {
            "supported": true
          },
          "supported": true
        },
        "context_management": {
          "clear_thinking_20251015": {
            "supported": true
          },
          "clear_tool_uses_20250919": {
            "supported": true
          },
          "compact_20260112": {
            "supported": true
          },
          "supported": true
        },
        "effort": {
          "high": {
            "supported": true
          },
          "low": {
            "supported": true
          },
          "max": {
            "supported": true
          },
          "medium": {
            "supported": true
          },
          "supported": true,
          "xhigh": {
            "supported": true
          }
        },
        "image_input": {
          "supported": true
        },
        "pdf_input": {
          "supported": true
        },
        "server_tools": {
          "code_execution": {
            "supported": true
          },
          "supported": true,
          "web_search": {
            "supported": true
          }
        },
        "structured_outputs": {
          "supported": true
        },
        "thinking": {
          "supported": true,
          "types": {
            "adaptive": {
              "supported": true
            },
            "between_tools": {
              "supported": true
            },
            "disabled": {
              "supported": true
            },
            "enabled": {
              "supported": true
            }
          }
        }
      },
      "created_at": "2026-09-21T00:00:00Z",
      "deprecated_at": "2019-12-27T18:11:19.117Z",
      "display_name": "Claude Opus 5.5",
      "lifecycle": "active",
      "line": "opus",
      "max_input_tokens": 0,
      "max_tokens": 0,
      "retires_at": "2019-12-27T18:11:19.117Z",
      "type": "model"
    }
  ],
  "first_id": "first_id",
  "has_more": true,
  "last_id": "last_id"
}
```
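
Each capability in this response exposes a `supported` flag, and some levels of the `capabilities` object can be `null`. As a sketch, a response can be filtered by any capability path while treating `null` as unsupported. The helper name `models_supporting` and its dotted-path argument are hypothetical, and `jq` is assumed to be installed.

```bash
# Hypothetical helper: models_supporting CAPABILITY_PATH
# Reads a List Models response on stdin and prints matching model IDs.
# Assumes jq is installed; the dotted path syntax is illustrative.
models_supporting() {
  jq -r --arg path "$1" '
    ($path | split(".")) as $keys
    | .data[]
    # getpath yields null when any level is null, so those models are skipped.
    | select(.capabilities | getpath($keys + ["supported"]) == true)
    | .id'
}

# Usage, assuming the response was saved to models.json (hypothetical file):
#   models_supporting pdf_input < models.json
#   models_supporting effort.xhigh < models.json
#   models_supporting thinking.types.adaptive < models.json
```

A `supported` value of `true` does not guarantee that every request succeeds; for example, an admin can still turn web search off for your organization.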

## Example (Claude Platform on AWS)

```bash
curl "https://aws-external-anthropic.$AWS_REGION.api.aws/v1/models" \
    -H 'anthropic-version: 2026-10-21' \
    --aws-sigv4 "aws:amz:$AWS_REGION:aws-external-anthropic" \
    --user "$AWS_ACCESS_KEY_ID:$AWS_SECRET_ACCESS_KEY" \
    -H "x-amz-security-token: $AWS_SESSION_TOKEN" \
    -H "anthropic-workspace-id: $ANTHROPIC_AWS_WORKSPACE_ID"
```

## Example (Google Cloud, Anthropic managed)

```bash
curl "https://claude.googleapis.com/v1/projects/$ANTHROPIC_GOOGLE_CLOUD_PROJECT/locations/global/workspaces/$ANTHROPIC_GOOGLE_CLOUD_WORKSPACE_ID/invoke/v1/models" \
    -H 'anthropic-version: 2026-10-21' \
    -H "Authorization: Bearer $(gcloud auth application-default print-access-token)"
```