---
title: List Organization Rate Limits
url: https://platform.claude.com/docs/en/api/beta/organization/rate_limits/list
---

# List Organization Rate Limits

**GET** `/v1/organizations/rate_limits`

List Messages API rate limits for your organization.

Each entry corresponds to one rate-limit group (either a model family
or an API-surface category such as the Message Batches API or the web
search tool) and contains the set of limiter values that apply to it.

When `limit` is omitted, every matching entry is returned in a single
page. When `limit` truncates the result, pass the response's `next_page`
value as the `page` parameter to fetch the remaining entries.
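
The pagination loop can be sketched as follows. This is a minimal example, assuming `curl` and `jq` are installed and `ANTHROPIC_API_KEY` is set; the function name `list_all_rate_limits` and the page size of `100` are illustrative choices, not part of the API.

```bash
# Hypothetical helper: print every rate-limit entry, one JSON object per line.
# Assumes curl and jq are installed and ANTHROPIC_API_KEY is set.
list_all_rate_limits() {
  local page="" body
  while :; do
    # -G sends the data as query parameters; `page` is added only when a
    # cursor is available. The page size of 100 is an arbitrary assumption.
    body=$(curl -sSf -G https://api.anthropic.com/v1/organizations/rate_limits \
      -H 'anthropic-version: 2026-10-21' \
      -H "Authorization: Bearer $ANTHROPIC_API_KEY" \
      --data-urlencode 'limit=100' \
      ${page:+--data-urlencode "page=$page"}) || return 1

    # Emit the entries on this page.
    printf '%s\n' "$body" | jq -c '.data[]'

    # A null next_page becomes an empty string, which ends the loop.
    page=$(printf '%s\n' "$body" | jq -r '.next_page // empty')
    [ -n "$page" ] || break
  done
}

# Usage: list_all_rate_limits > entries.jsonl
```

Because the cursor is opaque, the sketch URL-encodes it and passes it back unchanged rather than parsing it.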

## Query parameters

- `group_type: optional "batch" or "files" or "model_group" or 3 more`

  Filter by group type.

  - `"batch"`

  - `"files"`

  - `"model_group"`

  - `"skills"`

  - `"token_count"`

  - `"web_search"`

- `limit: optional number`

  Maximum number of items to return per page. Ranges from `1` to `1000`.

  When omitted, every remaining entry is returned in a single page and `next_page` is `null`.

  minimum: 1, maximum: 1000

- `model: optional string`

  Filter to the single entry whose group contains this model. Accepts full model names and aliases. Returns 404 if the model is not found or has no rate limits for this organization.

- `page: optional string`

  Opaque cursor from a previous response's `next_page`.
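
Since the `model` filter returns 404 for a model that is unknown or has no rate limits, a caller may want to treat that status separately from other failures. A minimal sketch, assuming `curl` is installed and `ANTHROPIC_API_KEY` is set; the function name `rate_limit_for_model` and its return codes are hypothetical.

```bash
# Hypothetical helper: print the response body for one model's entry.
# Return codes are an assumption: 0 = found, 2 = 404, 1 = any other failure.
rate_limit_for_model() {
  local response code
  # -w appends the HTTP status code on its own final line.
  response=$(curl -sS -G https://api.anthropic.com/v1/organizations/rate_limits \
    -H 'anthropic-version: 2026-10-21' \
    -H "Authorization: Bearer $ANTHROPIC_API_KEY" \
    --data-urlencode "model=$1" \
    -w '\n%{http_code}') || return 1
  code=$(printf '%s\n' "$response" | tail -n 1)

  case "$code" in
    200) printf '%s\n' "$response" | sed '$d' ;; # drop the status line
    404) echo "no rate limits found for model: $1" >&2; return 2 ;;
    *) echo "request failed with HTTP $code" >&2; return 1 ;;
  esac
}

# Usage (MODEL is a placeholder): rate_limit_for_model "$MODEL"
```

The `group_type` filter can be passed the same way, for example `--data-urlencode 'group_type=batch'`.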

## Headers

- `"anthropic-version": optional string`

  The version of the Claude API you want to use.

  See the [versioning documentation](https://platform.claude.com/docs/en/api/versioning?sdk=http) for details and the version history.

## Returns

- `data: array of BetaOrganizationRateLimit`

  Rate-limit entries for the organization, one per group.

  - `type: "rate_limit"`

    Object type. Always `rate_limit` for organization rate-limit entries.

    default: rate_limit

  - `id: string`

    Identifier of this rate-limit entry. It is stable within the organization and differs between organizations. Pass this value as `rate_limit_id` to set a workspace's overrides for this group. The group's own identifier is `group.id`.

  - `group: BetaOrganizationRateLimitModelGroup or BetaOrganizationRateLimitBatchGroup or BetaOrganizationRateLimitTokenCountGroup or 3 more`

    The rate-limit group this entry's limits apply to. Its `type` field identifies which of the variants below it is.

    - `BetaOrganizationRateLimitModelGroup object`

      - `type: "model_group"`

        Always `model_group`: a family of models.

        default: model_group

      - `id: string`

        Opaque identifier of the rate-limit group (for example, `rlg_01VPTCmyiu5ZLsWkcxYG2pY8`). It is the same in every organization and never changes, unlike the entry's own identifier, which differs per organization.

      - `display_name: string`

        Human-readable name of the model group (for example, `Claude Sonnet 4.x`). For display only; it may change.

    - `BetaOrganizationRateLimitBatchGroup object`

      - `type: "batch"`

        Always `batch`: the Message Batches API.

        default: batch

      - `id: string`

        Opaque identifier of the rate-limit group (for example, `rlg_01VPTCmyiu5ZLsWkcxYG2pY8`). It is the same in every organization and never changes, unlike the entry's own identifier, which differs per organization.

    - `BetaOrganizationRateLimitTokenCountGroup object`

      - `type: "token_count"`

        Always `token_count`: the Token Count API.

        default: token_count

      - `id: string`

        Opaque identifier of the rate-limit group (for example, `rlg_01VPTCmyiu5ZLsWkcxYG2pY8`). It is the same in every organization and never changes, unlike the entry's own identifier, which differs per organization.

    - `BetaOrganizationRateLimitFilesGroup object`

      - `type: "files"`

        Always `files`: the Files API.

        default: files

      - `id: string`

        Opaque identifier of the rate-limit group (for example, `rlg_01VPTCmyiu5ZLsWkcxYG2pY8`). It is the same in every organization and never changes, unlike the entry's own identifier, which differs per organization.

    - `BetaOrganizationRateLimitSkillsGroup object`

      - `type: "skills"`

        Always `skills`: the Skills API.

        default: skills

      - `id: string`

        Opaque identifier of the rate-limit group (for example, `rlg_01VPTCmyiu5ZLsWkcxYG2pY8`). It is the same in every organization and never changes, unlike the entry's own identifier, which differs per organization.

    - `BetaOrganizationRateLimitWebSearchGroup object`

      - `type: "web_search"`

        Always `web_search`: the Messages API web search tool.

        default: web_search

      - `id: string`

        Opaque identifier of the rate-limit group (for example, `rlg_01VPTCmyiu5ZLsWkcxYG2pY8`). It is the same in every organization and never changes, unlike the entry's own identifier, which differs per organization.

  - `limits: array of BetaOrganizationRateLimitValue`

    The limiter values that apply to this group.

    - `type: string`

      The limiter type (for example, `requests_per_minute` or `input_tokens_per_minute_cache_aware`).

    - `value: number`

      The configured limit value for this limiter type.

  - `models: array of string or null`

    Model names this entry's limits apply to, including aliases. `null` when `group.type` is not `"model_group"`. The list covers the models your organization has access to, so it can differ between organizations.

- `next_page: string or null`

  Opaque cursor for the next page of results, or `null` when no entries remain beyond this response.
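
Only `model_group` groups carry a `display_name`, so code that labels entries has to branch on `group.type`. The sketch below flattens a response into one tab-separated row per limiter value, assuming `jq` is installed; the function name `summarize_rate_limits` and the column layout are illustrative.

```bash
# Hypothetical helper: read a response on stdin and print one row per limiter.
# Assumed columns: group id, group name, limiter type, limiter value.
summarize_rate_limits() {
  jq -r '
    .data[]
    # Use display_name for model groups and fall back to the type otherwise.
    | (if .group.type == "model_group"
       then .group.display_name
       else .group.type end) as $name
    | .group.id as $group_id
    | .limits[]
    | [$group_id, $name, .type, .value]
    | @tsv'
}

# Usage (response.json is a placeholder): summarize_rate_limits < response.json
```

The rows are keyed on `group.id` because it never changes, whereas `display_name` is for display only and may change.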

## Example

```bash
# Requires ANTHROPIC_API_KEY to be set in the environment.
curl https://api.anthropic.com/v1/organizations/rate_limits \
    -H 'anthropic-version: 2026-10-21' \
    -H "Authorization: Bearer $ANTHROPIC_API_KEY"
```

### Response (200)

```json
{
  "data": [
    {
      "id": "id",
      "group": {
        "id": "id",
        "display_name": "display_name",
        "type": "model_group"
      },
      "limits": [
        {
          "type": "type",
          "value": 0
        }
      ],
      "models": [
        "string"
      ],
      "type": "rate_limit"
    }
  ],
  "next_page": "next_page"
}
```
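
Given a response of this shape, the entry `id` to use as `rate_limit_id` can be looked up locally by model name or alias. A minimal sketch, assuming `jq` is installed; the function name `entry_id_for_model` is hypothetical.

```bash
# Hypothetical helper: read a response on stdin and print the id of the
# entry whose models list contains the name given as the first argument.
entry_id_for_model() {
  # The ? in .models[]? skips entries where models is null (non-model groups).
  jq -r --arg model "$1" '
    .data[]
    | select(any(.models[]?; . == $model))
    | .id'
}

# Usage (MODEL and response.json are placeholders):
#   entry_id_for_model "$MODEL" < response.json
```

The function prints nothing when no entry on the page lists the model.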

## Example (Claude Platform on AWS)

```bash
# Signs the request with AWS Signature Version 4 using the AWS_* credentials below.
curl "https://aws-external-anthropic.$AWS_REGION.api.aws/v1/organizations/rate_limits" \
    -H 'anthropic-version: 2026-10-21' \
    --aws-sigv4 "aws:amz:$AWS_REGION:aws-external-anthropic" \
    --user "$AWS_ACCESS_KEY_ID:$AWS_SECRET_ACCESS_KEY" \
    -H "x-amz-security-token: $AWS_SESSION_TOKEN" \
    -H "anthropic-workspace-id: $ANTHROPIC_AWS_WORKSPACE_ID"
```

## Example (Google Cloud, Anthropic managed)

```bash
# Authenticates with an Application Default Credentials access token from gcloud.
curl "https://claude.googleapis.com/v1/projects/$ANTHROPIC_GOOGLE_CLOUD_PROJECT/locations/global/claudeOrganization/invoke/v1/organizations/rate_limits" \
    -H 'anthropic-version: 2026-10-21' \
    -H "Authorization: Bearer $(gcloud auth application-default print-access-token)"
```