---
title: List Organization Webhook Endpoints
url: https://platform.claude.com/docs/en/api/beta/organization/webhooks/list
---

# List Organization Webhook Endpoints

**GET** `/v1/organizations/webhooks`

List the organization's webhook endpoints.

An organization webhook endpoint belongs to the organization rather than to one of its workspaces. The list does not include webhook endpoints that belong to a workspace.

Every request must include the beta header `anthropic-beta: webhooks-2026-10-07`. A request without it returns `404`, exactly as if this API did not exist. Anthropic turns on organization webhook endpoints separately for each organization; until they are turned on for yours, requests also return `404`.

Organization webhook endpoints are in beta and are not available to organizations with HIPAA readiness enabled.
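
Because a `404` has two documented causes, sending the beta header rules one of them out. The following is a minimal sketch of an availability check, assuming the same headers as the example request on this page. The helper name `check_webhooks_access` and its messages are hypothetical.

```bash
# Hypothetical helper: report whether the list endpoint responds for this organization.
check_webhooks_access() {
  # Discard the response body and keep only the HTTP status code.
  http_code=$(curl -s -o /dev/null -w '%{http_code}' \
    https://api.anthropic.com/v1/organizations/webhooks \
    -H 'anthropic-version: 2026-10-21' \
    -H 'anthropic-beta: webhooks-2026-10-07' \
    -H "Authorization: Bearer $ANTHROPIC_API_KEY")

  case "$http_code" in
    200) echo 'available' ;;
    # Assumption: the beta header was sent, so a 404 likely means the feature is not on yet.
    404) echo 'not turned on for this organization' ;;
    *) echo "unexpected status: $http_code" ;;
  esac
}
```

With `ANTHROPIC_API_KEY` set, run `check_webhooks_access` before the first list call.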

## Query parameters

- `after_id: optional string`

  ID of a webhook endpoint to use as a pagination cursor. Returns the page of endpoints immediately after it in list order.

- `before_id: optional string`

  ID of a webhook endpoint to use as a pagination cursor. Of the endpoints that come before it in list order, returns the first `limit`, counted from the start of the list. It does not return the `limit` endpoints immediately before the cursor.

- `limit: optional number`

  Number of endpoints to return per page, up to `100`. The default value, `0`, is treated as `20`.

  default: 0, minimum: 0, maximum: 100

- `order: optional "asc" or "desc"`

  Sort order by `created_at`. Defaults to `desc`, newest first.

  - `"asc"`

  - `"desc"`
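
The two cursors are not mirror images of each other. This local sketch models the selection rules described above without calling the API. The IDs `e1` through `e5` and the helpers `list_ids`, `page_after`, and `page_before` are hypothetical.

```bash
# Hypothetical endpoint IDs, already in list order.
list_ids() { printf '%s\n' e1 e2 e3 e4 e5; }

# Models after_id: up to $2 IDs immediately after the cursor $1.
page_after() {
  list_ids | awk -v c="$1" -v n="$2" \
    'seen && count < n { print; count++ } $0 == c { seen = 1 }'
}

# Models before_id: up to $2 IDs from the start of the list, stopping at the cursor $1.
page_before() {
  list_ids | awk -v c="$1" -v n="$2" \
    '$0 == c { seen = 1 } !seen && count < n { print; count++ }'
}

page_after e2 2   # prints e3 and e4, one per line
page_before e5 2  # prints e1 and e2, not e3 and e4
```

Under these rules, `before_id` bounds the end of the list rather than stepping back one page.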

## Headers

- `"anthropic-version": optional string`

  The version of the Claude API you want to use.

  Read more about [versioning and our version history](https://platform.claude.com/docs/en/api/versioning?sdk=http).

- `"anthropic-beta": array of AnthropicBeta`

  This endpoint is in beta: requests must send `webhooks-2026-10-07` in this header.

  - `string`

  - `"computer-use-2024-10-22"`

  - `"computer-use-2025-01-24"`

  - `"output-128k-2025-02-19"`

  - `"mcp-client-2025-04-04"`

  - `"mcp-client-2025-11-20"`

  - `"dev-full-thinking-2025-05-14"`

  - `"interleaved-thinking-2025-05-14"`

  - `"code-execution-2025-05-22"`

  - `"context-1m-2025-08-07"`

  - `"context-management-2025-06-27"`

  - `"model-context-window-exceeded-2025-08-26"`

  - `"fast-mode-2026-02-01"`

  - `"output-300k-2026-03-24"`

  - `"user-profiles-2026-03-24"`

  - `"user-profiles-2026-08-18"`

  - `"user-profiles-2026-09-04"`

  - `"advisor-tool-2026-03-01"`

  - `"managed-agents-2026-04-01"`

  - `"dreaming-2026-04-21"`

  - `"thinking-token-count-2026-05-13"`

  - `"server-side-fallback-2026-06-01"`

  - `"server-side-fallback-2026-07-01"`

  - `"fallback-credit-2026-06-01"`

  - `"fallback-credit-2026-07-01"`

  - `"agent-memory-2026-07-22"`

  - `"mid-conversation-tool-changes-2026-07-01"`

  - `"compact-2026-01-12"`

  - `"computer-use-2025-11-24"`

  - `"mcp-tunnels-2026-06-22"`

  - `"structured-outputs-2025-11-13"`

  - `"task-budgets-2026-03-13"`

  - `"thinking-display-updates-2026-08-18"`

  - `"mid-conversation-output-config-2026-07-01"`

  - `"thinking-binding-controls-2026-08-01"`

  - `"mid-conversation-system-clear-at-2026-08-21"`

  - `"compact-2026-09-04"`

  - `"inline-tools-2026-09-15"`

  - `"mcp-client-2026-09-15"`

  - `"ce-plugins-2026-09-01"`

  - `"spend-limit-reads-2026-09-26"`

  - `"telemetry-destinations-2026-08-11"`

  - `"webhooks-2026-10-07"`

  - `"admin-user-sign-out-2026-10-08"`

  - `"message-threads-2026-08-12"`

  - `"analytics-usage-cost-2026-08-24"`

  - `"experimental-claude-tag-2026-10-21"`

  - `"admin-ip-allowlist-2026-10-22"`

  - `"ce-claude-code-managed-settings-2026-10-06"`

  - `"ce-connectors-2026-09-16"`

  - `"ce-project-tags-2026-10-09"`

  - `"efs-2026-10-01"`

  - `"google-managed-data-controls-2026-09-01"`

  - `"mcp-client-2026-11-21"`

  - `"platform-efs-attestation-2026-11-05"`

  - `"resumption-2026-10-08"`

  - `"thinking-display-titles-2026-12-01"`

  - `"user-profiles-billing-2026-10-01"`
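
The header accepts an array, and `webhooks-2026-10-07` must always be one of its values. A minimal sketch of building the header, assuming multiple values are joined with commas. The helper name `beta_header` is hypothetical.

```bash
# Hypothetical helper: print an anthropic-beta header that always includes the webhooks beta.
beta_header() {
  value='webhooks-2026-10-07'
  for beta in "$@"; do
    # Assumption: additional values are comma-separated. Skip a repeat of the required value.
    [ "$beta" = 'webhooks-2026-10-07' ] || value="$value,$beta"
  done
  printf 'anthropic-beta: %s\n' "$value"
}

beta_header                 # anthropic-beta: webhooks-2026-10-07
beta_header efs-2026-10-01  # anthropic-beta: webhooks-2026-10-07,efs-2026-10-01
```

Pass the result to curl as `-H "$(beta_header)"`.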

## Returns

- `data: array of BetaOrganizationWebhookEndpoint`

  The organization webhook endpoints on this page.

  - `id: string`

    ID of the webhook endpoint.

  - `created_at: string`

    When the endpoint was created, in RFC 3339 format.

    format: date-time

  - `description: string`

    Notes about the endpoint. An empty string when none were given.

  - `disabled_reason: string`

    Why Anthropic disabled the endpoint automatically. An empty string when the endpoint is enabled, or when you disabled it.

  - `enabled_events: array of "external_key.failed" or "external_key.recovered" or "external_storage.failed" or 4 more`

    The event types delivered to the endpoint.

    - `"external_key.failed"`

    - `"external_key.recovered"`

    - `"external_storage.failed"`

    - `"external_storage.recovered"`

    - `"user_profile.enforcement_action_opened"`

    - `"user_profile.enforcement_action_resolved"`

    - `"user_profile.program_status_updated"`

  - `name: string`

    A short label for the endpoint. An empty string when none was given.

  - `state: BetaOrganizationWebhookEndpointState`

    Whether deliveries are sent to the endpoint.

    - `"disabled"`

    - `"enabled"`

  - `updated_at: string`

    When the endpoint was last changed, in RFC 3339 format.

    format: date-time

  - `url: string`

    The HTTPS URL that deliveries are sent to.

- `has_more: boolean`

  Whether more endpoints follow this page in list order. When `before_id` is set, only endpoints before the cursor are considered.

- `first_id: optional string or null`

  First ID in the `data` list.

- `last_id: optional string or null`

  Last ID in the `data` list. Pass it as `after_id` to fetch the next page.
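
Together, `has_more` and `last_id` are enough to walk the whole list. The following is a minimal pagination sketch, assuming the same headers as the example request on this page. The helper name `list_all_webhook_pages` is hypothetical, and it reads the two fields with shell pattern matching and `sed` rather than a JSON parser.

```bash
# Hypothetical helper: print the JSON body of every page, in list order.
list_all_webhook_pages() {
  cursor=''
  while :; do
    # -G sends the --data-urlencode values as query parameters.
    # after_id is added only once a cursor is known.
    page=$(curl -sS --fail -G https://api.anthropic.com/v1/organizations/webhooks \
      --data-urlencode 'limit=100' \
      ${cursor:+--data-urlencode "after_id=$cursor"} \
      -H 'anthropic-version: 2026-10-21' \
      -H 'anthropic-beta: webhooks-2026-10-07' \
      -H "Authorization: Bearer $ANTHROPIC_API_KEY") || return 1
    printf '%s\n' "$page"

    # Assumption: the body has at most one space after the has_more colon.
    case "$page" in
      *'"has_more":true'* | *'"has_more": true'*) ;;
      *) break ;;
    esac

    # Use last_id as the next cursor, and stop if it is null or missing.
    cursor=$(printf '%s\n' "$page" | sed -n 's/.*"last_id" *: *"\([^"]*\)".*/\1/p')
    [ -n "$cursor" ] || break
  done
}
```

Requesting the maximum `limit` of `100` keeps the number of requests low. A JSON parser such as `jq` is a sturdier choice if you also need fields from `data`.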

## Example

```bash
curl https://api.anthropic.com/v1/organizations/webhooks \
    -H 'anthropic-version: 2026-10-21' \
    -H 'anthropic-beta: webhooks-2026-10-07' \
    -H "Authorization: Bearer $ANTHROPIC_API_KEY"
```
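
The request above uses the default order and page size. A minimal sketch of the same request with `order` and `limit` set, wrapped in a hypothetical helper named `list_webhooks`:

```bash
# Hypothetical helper: $1 is the sort order (default desc), $2 is the page size (default 20).
list_webhooks() {
  # -G sends the --data-urlencode values as query parameters.
  curl -sS -G https://api.anthropic.com/v1/organizations/webhooks \
    --data-urlencode "order=${1:-desc}" \
    --data-urlencode "limit=${2:-20}" \
    -H 'anthropic-version: 2026-10-21' \
    -H 'anthropic-beta: webhooks-2026-10-07' \
    -H "Authorization: Bearer $ANTHROPIC_API_KEY"
}
```

For example, `list_webhooks asc 50` requests up to 50 endpoints, oldest first.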

### Response (200)

```json
{
  "data": [
    {
      "id": "id",
      "created_at": "2019-12-27T18:11:19.117Z",
      "description": "description",
      "disabled_reason": "disabled_reason",
      "enabled_events": [
        "external_key.failed"
      ],
      "name": "name",
      "state": "disabled",
      "updated_at": "2019-12-27T18:11:19.117Z",
      "url": "url"
    }
  ],
  "has_more": true,
  "first_id": "first_id",
  "last_id": "last_id"
}
```
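
The `state` field alone does not say who disabled an endpoint; `disabled_reason` is non-empty only when Anthropic disabled it automatically. A minimal sketch of combining the two fields, where the helper name `describe_state` and its output labels are hypothetical:

```bash
# Hypothetical helper: $1 is an endpoint's state, $2 is its disabled_reason.
describe_state() {
  if [ "$1" = 'enabled' ]; then
    echo 'enabled'
  elif [ -n "$2" ]; then
    # A non-empty reason means Anthropic disabled the endpoint automatically.
    echo "disabled by Anthropic: $2"
  else
    # A disabled endpoint with an empty reason was disabled by you.
    echo 'disabled by you'
  fi
}

# Placeholder values from the sample response.
describe_state disabled disabled_reason  # disabled by Anthropic: disabled_reason
describe_state disabled ''               # disabled by you
```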