---
title: List Plugin Installation Settings
url: https://platform.claude.com/docs/en/api/beta/organization/plugins/installation_settings/list
---

# List Plugin Installation Settings

**GET** `/v1/organizations/plugins/{plugin_id}/installation_settings`

List the installation settings of an organization-owned Plugin, most recently
created first. These settings determine which members the Plugin is for.

The list holds the Plugin's own organization-wide setting (absent while the Plugin
inherits its marketplace's default) and each RBAC Group's own setting. A
member-owned Plugin has shares instead of installation settings, so this path
returns a 404 for it.
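
A caller that does not know who owns a Plugin can branch on the status code. The following is a minimal sketch; `probe_installation_settings` is a hypothetical helper name, and the version and authorization headers mirror this page's curl example.

```bash
# Hypothetical helper: report how this endpoint responds for a Plugin ID.
probe_installation_settings() {
  # Discard the body and keep only the HTTP status code.
  http_code=$(curl -s -o /dev/null -w '%{http_code}' \
    "https://api.anthropic.com/v1/organizations/plugins/$1/installation_settings" \
    -H 'anthropic-version: 2026-10-21' \
    -H "Authorization: Bearer $ANTHROPIC_API_KEY")

  case "$http_code" in
    200) echo "settings available" ;;
    404) echo "not found (possibly member-owned)" ;;
    *) echo "unexpected status: $http_code" ;;
  esac
}

# Usage: probe_installation_settings "$PLUGIN_ID"
```

The 404 branch says "possibly" because this endpoint also returns a 404 for other reasons, such as an `organization_id` the key cannot read.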

**Accepted credentials:** an Admin API key with the `read:plugins` or `read:org_audit` scope, or a Compliance Access Key with the `read:compliance_org_data` scope. The `read:compliance_org_data` scope is accepted only while the Compliance API is enabled.

**Rate limit:** 300 requests per minute for the organization the key was created in (the parent organization, if the key has no organization of its own), shared by all Plugins API `GET` and validation requests.
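
Because the budget is shared, each additional client has to space its requests further apart. This sketch estimates that spacing, assuming the clients split the limit evenly and nothing else consumes it; `min_interval_ms` is a hypothetical helper name.

```bash
LIMIT_PER_MINUTE=300

# Hypothetical helper: milliseconds each client waits between requests.
# Assumption: $1 clients share the limit evenly and there is no other traffic.
min_interval_ms() {
  echo $(( 60000 * $1 / LIMIT_PER_MINUTE ))
}

min_interval_ms 1  # prints 200
min_interval_ms 4  # prints 800
```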

The `anthropic-beta: ce-plugins-2026-09-01` header is accepted but not required. A request without it must send the `anthropic-version` header.

The Plugins API is available to Claude Enterprise organizations only. It is not available to Claude Platform (Claude Console) organizations or to organizations with HIPAA readiness enabled.
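
The header rule can be sketched as a small wrapper that always sends `anthropic-version` and can add the optional beta header. `plugins_get` and `USE_BETA_HEADER` are hypothetical names.

```bash
# Hypothetical wrapper: GET an API path, optionally adding the beta header.
plugins_get() {
  api_path=$1
  # Without the beta header, anthropic-version is mandatory, so always send it.
  set -- -H 'anthropic-version: 2026-10-21'
  # USE_BETA_HEADER is a hypothetical switch that defaults to off.
  if [ "${USE_BETA_HEADER:-0}" = 1 ]; then
    set -- "$@" -H 'anthropic-beta: ce-plugins-2026-09-01'
  fi

  curl -sS "https://api.anthropic.com$api_path" \
    "$@" \
    -H "Authorization: Bearer $ANTHROPIC_API_KEY"
}

# Usage: plugins_get "/v1/organizations/plugins/$PLUGIN_ID/installation_settings"
```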

## Path parameters

- `plugin_id: string`

  ID of the Plugin (prefixed `plugin_`).

## Query parameters

- `limit: optional number`

  Number of items to return per page.

  Defaults to `20`. Ranges from `1` to `100`.

  default: 20, minimum: 1, maximum: 100

- `organization_id: optional string`

  The organization to read, given as its UUID or its `org_`-prefixed ID. A value in neither form returns a 400.

  A `read:org_audit` or `read:compliance_org_data` key created for all of a parent organization's linked organizations can pass a child organization of that parent to read it instead of the organization the key was created in. An organization that is not a child of the key's parent, or one where the Plugins API is not available, returns a 404.

  Any other key may pass only its own organization's ID; a different organization returns a 404. A key with no organization of its own must always pass `organization_id`.

- `page: optional string`

  Set to the `next_page` token from the previous response to fetch the next page.

  maxLength: 2048

- `target_type: optional "organization" or "rbac_group"`

  Return only settings for this kind of target: `organization` (the organization-wide setting) or `rbac_group` (an RBAC Group's setting).

  - `"organization"`

  - `"rbac_group"`
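
One way to apply these parameters is to check `limit` and `target_type` locally and send optional values only when they are set. This is a minimal sketch; `list_settings` and its argument order are hypothetical.

```bash
# Hypothetical helper.
# Arguments: plugin_id [limit] [target_type] [organization_id]
list_settings() {
  plugin_id=$1
  limit=${2:-20}
  target_type=${3:-}
  organization_id=${4:-}

  # limit must be an integer from 1 to 100.
  case "$limit" in
    *[!0-9]*) echo "limit must be an integer" >&2; return 2 ;;
  esac
  if [ "$limit" -lt 1 ] || [ "$limit" -gt 100 ]; then
    echo "limit must be between 1 and 100" >&2
    return 2
  fi

  # target_type is either empty or one of the two documented values.
  case "$target_type" in
    '' | organization | rbac_group) ;;
    *) echo "unknown target_type: $target_type" >&2; return 2 ;;
  esac

  # Reuse the positional parameters to collect the query arguments.
  set -- --data-urlencode "limit=$limit"
  if [ -n "$target_type" ]; then
    set -- "$@" --data-urlencode "target_type=$target_type"
  fi
  if [ -n "$organization_id" ]; then
    set -- "$@" --data-urlencode "organization_id=$organization_id"
  fi

  # -G sends the encoded data as a query string on a GET request.
  curl -sS -G \
    "https://api.anthropic.com/v1/organizations/plugins/$plugin_id/installation_settings" \
    "$@" \
    -H 'anthropic-version: 2026-10-21' \
    -H "Authorization: Bearer $ANTHROPIC_API_KEY"
}

# Usage: list_settings "$PLUGIN_ID" 50 rbac_group
```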

## Headers

- `"anthropic-version": optional string`

  The version of the Claude API you want to use.

  Read more about versioning and our version history [here](https://platform.claude.com/docs/en/api/versioning?sdk=http).

- `"anthropic-beta": optional array of AnthropicBeta`

  Optional header to specify the beta version(s) you want to use.

  - `string`

  - `"computer-use-2024-10-22"`

  - `"computer-use-2025-01-24"`

  - `"output-128k-2025-02-19"`

  - `"mcp-client-2025-04-04"`

  - `"mcp-client-2025-11-20"`

  - `"dev-full-thinking-2025-05-14"`

  - `"interleaved-thinking-2025-05-14"`

  - `"code-execution-2025-05-22"`

  - `"context-1m-2025-08-07"`

  - `"context-management-2025-06-27"`

  - `"model-context-window-exceeded-2025-08-26"`

  - `"fast-mode-2026-02-01"`

  - `"output-300k-2026-03-24"`

  - `"user-profiles-2026-03-24"`

  - `"user-profiles-2026-08-18"`

  - `"user-profiles-2026-09-04"`

  - `"advisor-tool-2026-03-01"`

  - `"managed-agents-2026-04-01"`

  - `"dreaming-2026-04-21"`

  - `"thinking-token-count-2026-05-13"`

  - `"server-side-fallback-2026-06-01"`

  - `"server-side-fallback-2026-07-01"`

  - `"fallback-credit-2026-06-01"`

  - `"fallback-credit-2026-07-01"`

  - `"agent-memory-2026-07-22"`

  - `"mid-conversation-tool-changes-2026-07-01"`

  - `"compact-2026-01-12"`

  - `"computer-use-2025-11-24"`

  - `"mcp-tunnels-2026-06-22"`

  - `"structured-outputs-2025-11-13"`

  - `"task-budgets-2026-03-13"`

  - `"thinking-display-updates-2026-08-18"`

  - `"mid-conversation-output-config-2026-07-01"`

  - `"thinking-binding-controls-2026-08-01"`

  - `"mid-conversation-system-clear-at-2026-08-21"`

  - `"compact-2026-09-04"`

  - `"inline-tools-2026-09-15"`

  - `"mcp-client-2026-09-15"`

  - `"ce-plugins-2026-09-01"`

  - `"spend-limit-reads-2026-09-26"`

  - `"telemetry-destinations-2026-08-11"`

  - `"webhooks-2026-10-07"`

  - `"admin-user-sign-out-2026-10-08"`

  - `"message-threads-2026-08-12"`

  - `"analytics-usage-cost-2026-08-24"`

  - `"experimental-claude-tag-2026-10-21"`

  - `"admin-ip-allowlist-2026-10-22"`

  - `"ce-claude-code-managed-settings-2026-10-06"`

  - `"ce-connectors-2026-09-16"`

  - `"ce-project-tags-2026-10-09"`

  - `"efs-2026-10-01"`

  - `"google-managed-data-controls-2026-09-01"`

  - `"mcp-client-2026-11-21"`

  - `"platform-efs-attestation-2026-11-05"`

  - `"resumption-2026-10-08"`

  - `"thinking-display-titles-2026-12-01"`

  - `"user-profiles-billing-2026-10-01"`

## Returns

- `data: array of BetaPluginInstallationSetting`

  - `type: "plugin_installation_setting"`

    Always `plugin_installation_setting`.

    default: plugin_installation_setting

  - `created_at: string`

    When the target was first given a setting for this Plugin.

    format: date-time

  - `installation_preference: BetaPluginInstallationPreference`

    The setting the target holds for this Plugin. One of `required`, `auto_install`, `available`, or `not_available`. A stored value that this API does not yet name is returned unchanged.

    - `"auto_install"`

    - `"available"`

    - `"not_available"`

    - `"required"`

  - `plugin_id: string`

    The Plugin's ID.

  - `target: BetaPluginInstallationTarget`

    Whose setting this is: `organization` (the Plugin's own organization-wide setting) or `rbac_group` (one RBAC Group's own setting).

    - `BetaPluginTargetOrganization object`

      - `type: "organization"`

        Every member of the organization.

        default: organization

    - `BetaPluginTargetRBACGroup object`

      - `type: "rbac_group"`

        An RBAC Group.

        default: rbac_group

      - `rbac_group_id: string`

        The RBAC Group's ID.

  - `updated_at: string`

    When the target's setting last changed.

    format: date-time

- `next_page: string or null`

  Token to pass as `page` in the next request to retrieve the next page of data.
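
Reading every setting amounts to feeding `next_page` back as `page` until no token is returned. The loop below is a minimal sketch: `list_all_pages` is a hypothetical helper, and it stops when `next_page` is `null` on the last page.

```bash
# Hypothetical helper: print the response body of every page for a Plugin ID.
list_all_pages() {
  plugin_id=$1
  page=
  while :; do
    set -- --data-urlencode 'limit=100'
    if [ -n "$page" ]; then
      set -- "$@" --data-urlencode "page=$page"
    fi

    # -f makes curl fail on HTTP errors, which stops the loop.
    body=$(curl -fsS -G \
      "https://api.anthropic.com/v1/organizations/plugins/$plugin_id/installation_settings" \
      "$@" \
      -H 'anthropic-version: 2026-10-21' \
      -H "Authorization: Bearer $ANTHROPIC_API_KEY") || return 1
    printf '%s\n' "$body"

    # Extract a quoted next_page value; null does not match and yields "".
    # A null next_page marks the last page.
    page=$(printf '%s\n' "$body" |
      sed -n 's/.*"next_page"[[:space:]]*:[[:space:]]*"\([^"]*\)".*/\1/p')
    [ -n "$page" ] || break
  done
}

# Usage: list_all_pages "$PLUGIN_ID"
```

Requesting the maximum `limit` of `100` keeps the number of calls against the shared rate limit low. The `sed` match avoids extra dependencies; a real JSON parser is the safer choice where one is available.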

## Example

```bash
curl "https://api.anthropic.com/v1/organizations/plugins/$PLUGIN_ID/installation_settings" \
    -H 'anthropic-version: 2026-10-21' \
    -H "Authorization: Bearer $ANTHROPIC_API_KEY"
```

### Response (200)

```json
{
  "data": [
    {
      "created_at": "2026-03-14T09:26:53.589793Z",
      "installation_preference": "auto_install",
      "plugin_id": "plugin_01JyHfbRkZvD1gW7oTqXc3Ne",
      "target": {
        "type": "organization"
      },
      "type": "plugin_installation_setting",
      "updated_at": "2026-03-14T09:26:53.589793Z"
    }
  ],
  "next_page": "page_MjAyNi0wOS0xNlQxNDowNTowOVo"
}
```
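
Since `installation_preference` can hold a value this API does not yet name, code that reads the response should tolerate unrecognized values. A minimal sketch, where `summarize_settings`, its input format, and `response.json` are hypothetical:

```bash
# Hypothetical helper: read "<target> <preference>" lines from stdin and
# flag any preference outside the four documented values.
summarize_settings() {
  while read -r target preference; do
    case "$preference" in
      required | auto_install | available | not_available)
        echo "$target: $preference" ;;
      *)
        echo "$target: $preference (unrecognized value)" ;;
    esac
  done
}

echo "organization auto_install" | summarize_settings  # prints "organization: auto_install"

# With jq installed and the response saved as the hypothetical response.json:
#   jq -r '.data[] | "\(.target.rbac_group_id // .target.type) \(.installation_preference)"' \
#     response.json | summarize_settings
```

The `jq` filter labels a group setting with its `rbac_group_id` and falls back to `type` for the organization-wide setting, which has no group ID.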