---
title: List Plugin Marketplaces
url: https://platform.claude.com/docs/en/api/beta/organization/plugin_marketplaces/list
---

# List Plugin Marketplaces

**GET** `/v1/organizations/plugin_marketplaces`

List the plugin marketplaces that Plugins live in, newest first. The list includes
the organization's own marketplaces and its members' personal ones.

Plugin marketplaces are created, connected to a repository and deleted in
claude.ai, not through this API. The organization's library marketplace is the
organization-owned `manual` marketplace that uploads go to when no marketplace is
named. It is created the first time something is put in it and is listed from then on.

**Accepted credentials:** an Admin API key with the `read:plugins` or `read:org_audit` scope, or a Compliance Access Key with the `read:compliance_org_data` scope. The `read:compliance_org_data` scope is accepted only while the Compliance API is enabled.

**Rate limit:** 300 requests per minute for the organization the key was created in (the parent organization, if the key has no organization of its own), shared by all Plugins API `GET` and validation requests.
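
Because the limit is shared, a client can hit it even when its own request rate is low. Here is a minimal backoff sketch, assuming an exceeded limit is reported as HTTP 429. The helper name `get_with_backoff` and the retry schedule are hypothetical choices, not part of the API.

```bash
# Hypothetical helper: GET a URL, retrying with exponential backoff when rate limited.
# Assumption: an exceeded rate limit is reported as HTTP 429.
get_with_backoff() {
  local url="$1" delay=4 body code attempt
  body=$(mktemp)
  for attempt in 1 2 3 4 5; do
    # Write the response body to a temp file and capture only the status code.
    code=$(curl -sS -o "$body" -w '%{http_code}' "$url" \
      -H 'anthropic-version: 2026-10-21' \
      -H "Authorization: Bearer $ANTHROPIC_API_KEY")
    # Stop on any non-429 status, or when no attempts remain.
    if [ "$code" != 429 ] || [ "$attempt" -eq 5 ]; then
      break
    fi
    sleep "$delay"
    delay=$((delay * 2))
  done
  cat "$body"
  rm -f "$body"
  # Succeed only if the final status was 200.
  [ "$code" = 200 ]
}
```

The waits of 4, 8, 16 and 32 seconds add up to 60 seconds, so the retries span one full minute before giving up.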

The `anthropic-beta: ce-plugins-2026-09-01` header is accepted but not required. A request without it must send `anthropic-version`. The Plugins API is available to Claude Enterprise organizations only. It is not available to Claude Platform (Claude Console) organizations, or to organizations with HIPAA readiness enabled.
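
The header rule leaves two request shapes, sketched here with a hypothetical `list_marketplaces` wrapper. Both send `anthropic-version`, and one also adds the beta header.

```bash
# Hypothetical wrapper: send anthropic-version, with or without the beta header.
list_marketplaces() {
  local headers=(-H 'anthropic-version: 2026-10-21')
  case "$1" in
    # The beta header is accepted but not required.
    beta)    headers+=(-H 'anthropic-beta: ce-plugins-2026-09-01') ;;
    # Without the beta header, anthropic-version is required.
    version) ;;
    *)       echo 'usage: list_marketplaces beta|version' >&2; return 2 ;;
  esac
  curl -sS https://api.anthropic.com/v1/organizations/plugin_marketplaces \
    "${headers[@]}" \
    -H "Authorization: Bearer $ANTHROPIC_API_KEY"
}
```

For example, `list_marketplaces version` sends the request without the beta header.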

## Query parameters

- `limit: optional number`

  Number of items to return per page.

  Defaults to `20`. Ranges from `1` to `1000`.

  default: 20, minimum: 1, maximum: 1000

- `organization_id: optional string`

  The organization to read, given as its UUID or its `org_`-prefixed ID. A value that is neither returns a 400.

  A `read:org_audit` or `read:compliance_org_data` key created for all of a parent organization's linked organizations may pass a child organization of that parent, which is then read instead of the organization the key was created in. An organization that is not a child of the key's parent, or where the Plugins API is not available, returns a 404.

  Any other key may pass only its own organization's ID; another organization returns a 404. A key with no organization of its own must always pass `organization_id`.

- `owner_type: optional BetaPluginOwnerType`

  Filter by owner: `organization` for the organization's plugin marketplaces, `user` for members' personal plugin marketplaces.

  - `"organization"`

  - `"user"`

- `page: optional string`

  Optionally set to the `next_page` token from the previous response.

  maxLength: 2048

- `source: optional BetaPluginMarketplaceSource`

  Return only plugin marketplaces with this `source`: `manual` for those whose Plugins are uploaded; `github`, `gitlab` or `public_git` for those synchronized from a Git repository. `directory` (Anthropic's catalog) is never listed here.

  - `"directory"`

  - `"github"`

  - `"gitlab"`

  - `"manual"`

  - `"public_git"`
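
To show how these parameters fit together, here is a minimal sketch that lists a child organization's own marketplaces for one `source`. The function name `list_child_marketplaces` is hypothetical. The sketch assumes the key is allowed to read that child organization.

```bash
# Hypothetical helper: list_child_marketplaces ORG_ID SOURCE [LIMIT]
list_child_marketplaces() {
  local org_id="$1" src="$2" limit="${3:-20}"
  # limit must be an integer from 1 to 1000; check it before spending a request.
  case "$limit" in
    *[!0-9]*) echo 'limit must be an integer' >&2; return 2 ;;
  esac
  if [ "$limit" -lt 1 ] || [ "$limit" -gt 1000 ]; then
    echo 'limit must be between 1 and 1000' >&2
    return 2
  fi
  # -G moves the URL-encoded fields into the query string of a GET request.
  curl -sS -G https://api.anthropic.com/v1/organizations/plugin_marketplaces \
    --data-urlencode "organization_id=$org_id" \
    --data-urlencode 'owner_type=organization' \
    --data-urlencode "source=$src" \
    --data-urlencode "limit=$limit" \
    -H 'anthropic-version: 2026-10-21' \
    -H "Authorization: Bearer $ANTHROPIC_API_KEY"
}
```

For example, `list_child_marketplaces "$CHILD_ORG_ID" github 100`, where `CHILD_ORG_ID` is a hypothetical variable holding the child's UUID or `org_`-prefixed ID.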

## Headers

- `"anthropic-version": optional string`

  The version of the Claude API you want to use. Required when the request does not send the `anthropic-beta: ce-plugins-2026-09-01` header.

  Read more about versioning and our version history [here](https://platform.claude.com/docs/en/api/versioning?sdk=http).

- `"anthropic-beta": optional array of AnthropicBeta`

  Optional header to specify the beta version(s) you want to use.

  - `string`

  - `"computer-use-2024-10-22"`

  - `"computer-use-2025-01-24"`

  - `"output-128k-2025-02-19"`

  - `"mcp-client-2025-04-04"`

  - `"mcp-client-2025-11-20"`

  - `"dev-full-thinking-2025-05-14"`

  - `"interleaved-thinking-2025-05-14"`

  - `"code-execution-2025-05-22"`

  - `"context-1m-2025-08-07"`

  - `"context-management-2025-06-27"`

  - `"model-context-window-exceeded-2025-08-26"`

  - `"fast-mode-2026-02-01"`

  - `"output-300k-2026-03-24"`

  - `"user-profiles-2026-03-24"`

  - `"user-profiles-2026-08-18"`

  - `"user-profiles-2026-09-04"`

  - `"advisor-tool-2026-03-01"`

  - `"managed-agents-2026-04-01"`

  - `"dreaming-2026-04-21"`

  - `"thinking-token-count-2026-05-13"`

  - `"server-side-fallback-2026-06-01"`

  - `"server-side-fallback-2026-07-01"`

  - `"fallback-credit-2026-06-01"`

  - `"fallback-credit-2026-07-01"`

  - `"agent-memory-2026-07-22"`

  - `"mid-conversation-tool-changes-2026-07-01"`

  - `"compact-2026-01-12"`

  - `"computer-use-2025-11-24"`

  - `"mcp-tunnels-2026-06-22"`

  - `"structured-outputs-2025-11-13"`

  - `"task-budgets-2026-03-13"`

  - `"thinking-display-updates-2026-08-18"`

  - `"mid-conversation-output-config-2026-07-01"`

  - `"thinking-binding-controls-2026-08-01"`

  - `"mid-conversation-system-clear-at-2026-08-21"`

  - `"compact-2026-09-04"`

  - `"inline-tools-2026-09-15"`

  - `"mcp-client-2026-09-15"`

  - `"ce-plugins-2026-09-01"`

  - `"spend-limit-reads-2026-09-26"`

  - `"telemetry-destinations-2026-08-11"`

  - `"webhooks-2026-10-07"`

  - `"admin-user-sign-out-2026-10-08"`

  - `"message-threads-2026-08-12"`

  - `"analytics-usage-cost-2026-08-24"`

  - `"experimental-claude-tag-2026-10-21"`

  - `"admin-ip-allowlist-2026-10-22"`

  - `"ce-claude-code-managed-settings-2026-10-06"`

  - `"ce-connectors-2026-09-16"`

  - `"ce-project-tags-2026-10-09"`

  - `"efs-2026-10-01"`

  - `"google-managed-data-controls-2026-09-01"`

  - `"mcp-client-2026-11-21"`

  - `"platform-efs-attestation-2026-11-05"`

  - `"resumption-2026-10-08"`

  - `"thinking-display-titles-2026-12-01"`

  - `"user-profiles-billing-2026-10-01"`
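
Since `anthropic-beta` is an array, one request can name several betas. This small sketch builds the header, assuming array values are sent as a single comma-separated list. The `beta_header` helper and the pair of betas shown are illustrative only.

```bash
# Hypothetical helper: join beta names into one anthropic-beta header.
# Assumption: multiple betas are sent comma-separated in a single header.
beta_header() {
  local IFS=,
  printf 'anthropic-beta: %s\n' "$*"
}

beta_header ce-plugins-2026-09-01 ce-connectors-2026-09-16
# prints: anthropic-beta: ce-plugins-2026-09-01,ce-connectors-2026-09-16
```

Pass the result to curl with `-H "$(beta_header ce-plugins-2026-09-01)"`.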

## Returns

- `data: array of BetaPluginMarketplace`

  - `type: "plugin_marketplace"`

    Always `plugin_marketplace`.

    default: plugin_marketplace

  - `id: string`

    The plugin marketplace's ID, prefixed `marketplace_`.

  - `created_at: string`

    When the plugin marketplace was created, as an RFC 3339 timestamp.

    format: date-time

  - `default_installation_preference: BetaPluginInstallationPreference or null`

    For an organization plugin marketplace, the organization-wide setting applied to every Plugin in it that has no setting of its own. Null for a member's personal plugin marketplace. One of `required`, `auto_install`, `available`, `not_available`; a value this API does not yet name is returned as stored.

    - `"auto_install"`

    - `"available"`

    - `"not_available"`

    - `"required"`

  - `last_sync_ended_at: string or null`

    When the most recently finished synchronization attempt ended, whatever its outcome, as an RFC 3339 timestamp. For a repository plugin marketplace that no synchronization has run on yet, this is when the marketplace was created. Null for a plugin marketplace that is not synchronized from a repository.

    format: date-time

  - `last_sync_read_sha: string or null`

    The commit read by the last synchronization attempt that reached the repository, whether or not its content was then accepted (see `sync_status`). An attempt that ends in `failed_auth` or `failed_transient` leaves it unchanged. Null until an attempt first reads the repository, and for a plugin marketplace that is not synchronized from a repository.

  - `name: string`

    The plugin marketplace's name, fixed for its lifetime.

  - `owner: BetaPluginOwner`

    The organization, or the member whose personal plugin marketplace it is.

    - `BetaPluginOwnerOrganization object`

      - `type: "organization"`

        The organization owns the plugin marketplace.

        default: organization

    - `BetaPluginOwnerUser object`

      - `type: "user"`

        The plugin marketplace is one member's personal marketplace.

        default: user

      - `user_id: string`

        The member's User ID.

  - `source: BetaPluginMarketplaceSource`

    Where the plugin marketplace's Plugins come from: `manual` when they are uploaded; `github`, `gitlab` or `public_git` when they are synchronized from the Git repository the owner connected, in which case nothing can be uploaded to the marketplace. `directory` is Anthropic's own catalog, which this API does not list. A value this API does not yet name is returned as stored.

    - `"directory"`

    - `"github"`

    - `"gitlab"`

    - `"manual"`

    - `"public_git"`

  - `sync_status: "failed_auth" or "failed_content" or "failed_limits" or 3 more or null`

    Outcome of the plugin marketplace's most recent synchronization: one of `success`, `in_progress`, `failed_content`, `failed_transient`, `failed_auth`, `failed_limits`; a value this API does not yet name is returned as stored. Null until a synchronization is first attempted, so always null for a `manual` plugin marketplace.

    - `"failed_auth"`

    - `"failed_content"`

    - `"failed_limits"`

    - `"failed_transient"`

    - `"in_progress"`

    - `"success"`

- `next_page: string or null`

  Token to pass as `page` in the subsequent request to retrieve the next page of data.
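
Feeding `next_page` back in as `page` gives a simple pagination loop. This is a minimal sketch, assuming a null `next_page` marks the last page. The name `list_all_marketplaces` is hypothetical, and `sed` stands in for a real JSON parser.

```bash
# Hypothetical helper: print every page of results, one JSON response after another.
list_all_marketplaces() {
  local page='' resp
  while :; do
    # Send `page` only once a token is known; --fail makes HTTP errors stop the loop.
    resp=$(curl -sS --fail -G \
      https://api.anthropic.com/v1/organizations/plugin_marketplaces \
      --data-urlencode 'limit=1000' \
      ${page:+--data-urlencode "page=$page"} \
      -H 'anthropic-version: 2026-10-21' \
      -H "Authorization: Bearer $ANTHROPIC_API_KEY") || return 1
    printf '%s\n' "$resp"
    # Extract the quoted token; a JSON null does not match and leaves it empty.
    page=$(printf '%s\n' "$resp" |
      sed -n 's/.*"next_page"[[:space:]]*:[[:space:]]*"\([^"]*\)".*/\1/p')
    # Assumption: a null next_page means there are no more pages.
    [ -n "$page" ] || break
  done
}
```

Requesting the maximum `limit` of 1000 keeps the number of calls against the shared rate limit low.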

## Example

```bash
curl https://api.anthropic.com/v1/organizations/plugin_marketplaces \
    -H 'anthropic-version: 2026-10-21' \
    -H "Authorization: Bearer $ANTHROPIC_API_KEY"
```

### Response (200)

```json
{
  "data": [
    {
      "id": "marketplace_01HxQ3v9KpZ2mTn8RwLc4Ys7",
      "created_at": "2026-03-14T09:26:53.589793Z",
      "default_installation_preference": "auto_install",
      "last_sync_ended_at": "2026-03-14T09:26:53.589793Z",
      "last_sync_read_sha": "9fceb02d0ae598e95dc970b74767f19372d61af8",
      "name": "engineering-tools",
      "owner": {
        "type": "organization"
      },
      "source": "directory",
      "sync_status": "success",
      "type": "plugin_marketplace"
    }
  ],
  "next_page": "page_MjAyNi0wOS0xNlQxNDowNTowOVo"
}
```
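
In a response like this one, `sync_status` tells you how to read `last_sync_read_sha`. The sketch here encodes those rules in a hypothetical `describe_sync` helper, and it passes unnamed values through because the API returns them as stored.

```bash
# Hypothetical helper: explain what last_sync_read_sha means for a given sync_status.
describe_sync() {
  case "$1" in
    success)
      echo 'sha was read and accepted' ;;
    failed_content|failed_limits)
      # The sha is the commit read by the last attempt that reached the repository.
      echo 'sha is the last commit read, whether or not it was accepted' ;;
    failed_auth|failed_transient)
      # These outcomes leave last_sync_read_sha unchanged.
      echo 'sha unchanged by this attempt' ;;
    in_progress)
      echo 'synchronization still running' ;;
    null)
      # Always the case for a manual marketplace.
      echo 'no synchronization attempted' ;;
    *)
      # Values the API does not yet name are returned as stored.
      echo "unrecognized status: $1" ;;
  esac
}

describe_sync failed_auth
# prints: sha unchanged by this attempt
```

If `jq` is available, `jq -r '.data[].sync_status'` prints one status per line, with `null` for a JSON null, ready to pass to the helper.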