---
title: List Plugin Shares
url: https://platform.claude.com/docs/en/api/beta/organization/plugins/shares/list
---

# List Plugin Shares

**GET** `/v1/organizations/plugins/{plugin_id}/shares`

List the shares that the owner of a member-owned Plugin has given, most recently granted
first. Each share targets every member of the organization, one RBAC Group, or one member.

Shares are read-only in this API: members give and withdraw them in claude.ai. Every
share listed was given by the Plugin's `owner`. An organization-owned Plugin has
installation settings instead of shares, so this path returns 404 for such a Plugin.
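
A minimal sketch of handling that 404, using only the HTTP status code. The helper name `check_shares` is hypothetical, the headers are copied from this page's curl example, and `ANTHROPIC_API_KEY` is assumed to hold an accepted credential.

```bash
# Hypothetical helper: report whether a Plugin has a share list.
# Assumes ANTHROPIC_API_KEY is set to an accepted credential.
check_shares() {
  # Discard the body and keep only the HTTP status code.
  status=$(curl -s -o /dev/null -w '%{http_code}' \
      "https://api.anthropic.com/v1/organizations/plugins/$1/shares?limit=1" \
      -H 'anthropic-version: 2026-10-21' \
      -H "Authorization: Bearer $ANTHROPIC_API_KEY")

  case "$status" in
    200) echo "$1: share list available" ;;
    404) echo "$1: no share list (possibly organization-owned)" ;;
    *)   echo "$1: unexpected HTTP status $status" >&2; return 1 ;;
  esac
}
```

Call it as `check_shares "$PLUGIN_ID"`. The sketch says "possibly" because a 404 alone does not prove the Plugin is organization-owned; a disallowed `organization_id`, for example, also returns 404.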

**Accepted credentials:** an Admin API key with the `read:plugins` or `read:org_audit` scope, or a Compliance Access Key with the `read:compliance_org_data` scope. The `read:compliance_org_data` scope is accepted only while the Compliance API is enabled.

**Rate limit:** 300 requests per minute for the organization the key was created in (the parent organization, if the key has no organization of its own), shared by all Plugins API `GET` and validation requests.
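
A limit of 300 requests per minute averages to one request every 0.2 seconds, split across every client that shares the budget. One possible way to pace requests is sketched here, assuming that evenly spaced calls stay within the limit and that `sleep` accepts fractional seconds (GNU and BSD versions do). The helpers `pause_seconds` and `paced_share_lists` are hypothetical.

```bash
RATE_LIMIT_PER_MINUTE=300

# Hypothetical helper: seconds each of N concurrent clients waits between calls.
pause_seconds() {
  ms=$(( 60000 * $1 / RATE_LIMIT_PER_MINUTE ))
  printf '%d.%03d\n' $(( ms / 1000 )) $(( ms % 1000 ))
}

# Hypothetical helper: paced_share_lists CLIENT_COUNT PLUGIN_ID...
# Assumes even spacing keeps the organization under the shared limit.
paced_share_lists() {
  pause=$(pause_seconds "$1")
  shift
  for plugin_id in "$@"; do
    curl -sS "https://api.anthropic.com/v1/organizations/plugins/$plugin_id/shares" \
        -H 'anthropic-version: 2026-10-21' \
        -H "Authorization: Bearer $ANTHROPIC_API_KEY"
    echo            # separate consecutive response bodies
    sleep "$pause"
  done
}
```

For example, `pause_seconds 1` prints `0.200` and `pause_seconds 4` prints `0.800`.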

The Plugins API is available to Claude Enterprise organizations only. It is not available to Claude Platform (Claude Console) organizations, or to organizations with HIPAA readiness enabled.

The `anthropic-beta: ce-plugins-2026-09-01` header is accepted but not required. A request that omits it must send the `anthropic-version` header.
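
The header rule can be sketched as an optional beta header on top of the version header. The helper `list_shares` and its `beta` argument are hypothetical, and the version value is copied from this page's curl example.

```bash
# Hypothetical helper: list_shares PLUGIN_ID [beta]
list_shares() {
  # Without the beta header, anthropic-version is required.
  headers=(-H 'anthropic-version: 2026-10-21')
  case "${2:-}" in
    # The beta header is accepted but not required.
    beta) headers+=(-H 'anthropic-beta: ce-plugins-2026-09-01') ;;
  esac

  curl -sS "https://api.anthropic.com/v1/organizations/plugins/$1/shares" \
      "${headers[@]}" \
      -H "Authorization: Bearer $ANTHROPIC_API_KEY"
}
```

`list_shares "$PLUGIN_ID"` sends the version header, and `list_shares "$PLUGIN_ID" beta` sends the beta header as well.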

## Path parameters

- `plugin_id: string`

  ID of the Plugin (prefixed `plugin_`).

## Query parameters

- `limit: optional number`

  Number of items to return per page.

  Defaults to `20`. Ranges from `1` to `100`.

  default: 20, minimum: 1, maximum: 100

- `organization_id: optional string`

  The organization to read, given as its UUID or its `org_`-prefixed ID. A value in neither format returns a 400.

  A `read:org_audit` or `read:compliance_org_data` key created for all of a parent organization's linked organizations may pass a child organization of that parent, which is then read instead of the organization the key was created in. An organization that is not a child of the key's parent, or where the Plugins API is not available, returns a 404.

  Any other key may pass only its own organization's ID; another organization returns a 404.

  A key with no organization of its own must always pass `organization_id`.

- `page: optional string`

  Set to the `next_page` token from the previous response to retrieve the next page.

  maxLength: 2048

- `target_type: optional "organization" or "organization_member" or "rbac_group"`

  Return only shares with this kind of target: `organization` (every member), `rbac_group` (one RBAC Group), or `organization_member` (one member).

  - `"organization"`

  - `"organization_member"`

  - `"rbac_group"`

## Headers

- `"anthropic-version": optional string`

  The version of the Claude API you want to use. Required when the request omits the `anthropic-beta: ce-plugins-2026-09-01` header.

  Read more about [versioning and our version history](https://platform.claude.com/docs/en/api/versioning?sdk=http).

- `"anthropic-beta": optional array of AnthropicBeta`

  Optional header to specify the beta version(s) you want to use.

  - `string`

  - `"computer-use-2024-10-22"`

  - `"computer-use-2025-01-24"`

  - `"output-128k-2025-02-19"`

  - `"mcp-client-2025-04-04"`

  - `"mcp-client-2025-11-20"`

  - `"dev-full-thinking-2025-05-14"`

  - `"interleaved-thinking-2025-05-14"`

  - `"code-execution-2025-05-22"`

  - `"context-1m-2025-08-07"`

  - `"context-management-2025-06-27"`

  - `"model-context-window-exceeded-2025-08-26"`

  - `"fast-mode-2026-02-01"`

  - `"output-300k-2026-03-24"`

  - `"user-profiles-2026-03-24"`

  - `"user-profiles-2026-08-18"`

  - `"user-profiles-2026-09-04"`

  - `"advisor-tool-2026-03-01"`

  - `"managed-agents-2026-04-01"`

  - `"dreaming-2026-04-21"`

  - `"thinking-token-count-2026-05-13"`

  - `"server-side-fallback-2026-06-01"`

  - `"server-side-fallback-2026-07-01"`

  - `"fallback-credit-2026-06-01"`

  - `"fallback-credit-2026-07-01"`

  - `"agent-memory-2026-07-22"`

  - `"mid-conversation-tool-changes-2026-07-01"`

  - `"compact-2026-01-12"`

  - `"computer-use-2025-11-24"`

  - `"mcp-tunnels-2026-06-22"`

  - `"structured-outputs-2025-11-13"`

  - `"task-budgets-2026-03-13"`

  - `"thinking-display-updates-2026-08-18"`

  - `"mid-conversation-output-config-2026-07-01"`

  - `"thinking-binding-controls-2026-08-01"`

  - `"mid-conversation-system-clear-at-2026-08-21"`

  - `"compact-2026-09-04"`

  - `"inline-tools-2026-09-15"`

  - `"mcp-client-2026-09-15"`

  - `"ce-plugins-2026-09-01"`

  - `"spend-limit-reads-2026-09-26"`

  - `"telemetry-destinations-2026-08-11"`

  - `"webhooks-2026-10-07"`

  - `"admin-user-sign-out-2026-10-08"`

  - `"message-threads-2026-08-12"`

  - `"analytics-usage-cost-2026-08-24"`

  - `"experimental-claude-tag-2026-10-21"`

  - `"admin-ip-allowlist-2026-10-22"`

  - `"ce-claude-code-managed-settings-2026-10-06"`

  - `"ce-connectors-2026-09-16"`

  - `"ce-project-tags-2026-10-09"`

  - `"efs-2026-10-01"`

  - `"google-managed-data-controls-2026-09-01"`

  - `"mcp-client-2026-11-21"`

  - `"platform-efs-attestation-2026-11-05"`

  - `"resumption-2026-10-08"`

  - `"thinking-display-titles-2026-12-01"`

  - `"user-profiles-billing-2026-10-01"`

## Returns

- `data: array of BetaPluginShare`

  - `type: "plugin_share"`

    Always `plugin_share`.

    default: plugin_share

  - `granted_at: string`

    When the share was given. Changing a share's role in claude.ai re-grants the share, so `granted_at` then holds the time of that change.

    format: date-time

  - `plugin_id: string`

    The Plugin's ID.

  - `target: BetaPluginShareTarget`

    Who the Plugin is shared with: `organization` (every member), `rbac_group` (one RBAC Group), or `organization_member` (one member).

    - `BetaPluginTargetOrganization object`

      - `type: "organization"`

        Every member of the organization.

        default: organization

    - `BetaPluginTargetRBACGroup object`

      - `type: "rbac_group"`

        An RBAC Group.

        default: rbac_group

      - `rbac_group_id: string`

        The RBAC Group's ID.

    - `BetaPluginTargetOrganizationMember object`

      - `type: "organization_member"`

        One member of the organization.

        default: organization_member

      - `user_id: string`

        The member's User ID.

- `next_page: string or null`

  Token to pass as `page` in the next request to retrieve the next page of data.
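
A minimal pagination sketch that feeds each `next_page` token back as `page`. It assumes a `null` token marks the last page. The helper name `list_all_shares` is hypothetical, and the `sed` pattern is a lightweight stand-in for a JSON parser.

```bash
# Hypothetical helper: print every page of shares for PLUGIN_ID, one body per page.
list_all_shares() {
  plugin_id=$1
  page=''

  while :; do
    # Send "page" only after the first request.
    set -- --data-urlencode 'limit=100'
    if [ -n "$page" ]; then
      set -- "$@" --data-urlencode "page=$page"
    fi

    # -f makes curl exit non-zero on HTTP errors, which stops the loop.
    body=$(curl -sS -f -G \
        "https://api.anthropic.com/v1/organizations/plugins/$plugin_id/shares" \
        "$@" \
        -H 'anthropic-version: 2026-10-21' \
        -H "Authorization: Bearer $ANTHROPIC_API_KEY") || return 1
    printf '%s\n' "$body"

    # A string token matches the pattern; null does not, leaving page empty.
    page=$(printf '%s\n' "$body" |
      sed -n 's/.*"next_page"[[:space:]]*:[[:space:]]*"\([^"]*\)".*/\1/p')

    # Assumption: a null next_page means there are no more pages.
    [ -n "$page" ] || break
  done
}
```

Requesting the maximum `limit` of 100 keeps the number of calls against the shared rate limit low. Where jq is installed, `jq -r '.next_page // empty'` is a sturdier way to read the token.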

## Example

```bash
# PLUGIN_ID is the plugin_-prefixed ID; ANTHROPIC_API_KEY is an accepted credential.
curl "https://api.anthropic.com/v1/organizations/plugins/$PLUGIN_ID/shares" \
    -H 'anthropic-version: 2026-10-21' \
    -H "Authorization: Bearer $ANTHROPIC_API_KEY"
```

### Response (200)

```json
{
  "data": [
    {
      "granted_at": "2026-03-14T09:26:53.589793Z",
      "plugin_id": "plugin_01JyHfbRkZvD1gW7oTqXc3Ne",
      "target": {
        "type": "organization"
      },
      "type": "plugin_share"
    }
  ],
  "next_page": "page_MjAyNi0wOS0xNlQxNDowNTowOVo"
}
```
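
The fields on `target` depend on its `type`, so a client typically branches on that value. A minimal sketch, assuming jq is installed; the helper name `summarize_shares` and the `-` placeholder are illustrative choices.

```bash
# Hypothetical helper: read a response body on stdin and print one
# tab-separated line per share: granted_at, target type, target ID.
summarize_shares() {
  jq -r '.data[]
    | [ .granted_at,
        .target.type,
        (if .target.type == "rbac_group" then .target.rbac_group_id
         elif .target.type == "organization_member" then .target.user_id
         else "-" end) ]
    | @tsv'
}
```

Pipe the curl output into `summarize_shares`. An `organization` target has no ID field, so its third column is `-`.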