---
title: List Plugin Versions
url: https://platform.claude.com/docs/en/api/beta/organization/plugins/versions/list
---

# List Plugin Versions

**GET** `/v1/organizations/plugins/{plugin_id}/versions`

List a Plugin's versions, newest first.

The first item of the first page is the version the Plugin's `latest_version_id`
refers to.

**Accepted credentials:** an Admin API key with the `read:plugins` or `read:org_audit` scope, or a Compliance Access Key with the `read:compliance_org_data` scope. The `read:compliance_org_data` scope is accepted only while the Compliance API is enabled.

**Rate limit:** 300 requests per minute for the organization the key was created in (the parent organization, if the key has no organization of its own), shared by all Plugins API `GET` and validation requests.
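
Because the limit is shared, each client that calls the Plugins API uses part of the same budget. A minimal pacing sketch, assuming the callers split the budget equally and space their requests evenly (the `min_interval_ms` helper is hypothetical, and even spacing is a client-side choice, not a documented requirement):

```bash
# Documented limit, shared by all Plugins API GET and validation requests.
RATE_LIMIT_PER_MIN=300

# Hypothetical helper: milliseconds each of N callers waits between requests
# so that together they stay within the limit. Assumes equal, even shares.
min_interval_ms() {
  echo $(( 60000 * $1 / RATE_LIMIT_PER_MIN ))
}

min_interval_ms 1   # prints 200
min_interval_ms 4   # prints 800
```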

The `anthropic-beta: ce-plugins-2026-09-01` header is accepted but not required. A request without it must send `anthropic-version`. The Plugins API is available to Claude Enterprise organizations only. It is not available to Claude Platform (Claude Console) organizations, or to organizations with HIPAA readiness enabled.
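
A minimal sketch of the header rule, which also fetches only the newest version by requesting a single item. The `latest_version_page` helper and its `beta` switch are hypothetical; the version date and the `Authorization` header follow the example on this page, and `ANTHROPIC_API_KEY` is assumed to hold an accepted credential.

```bash
# Hypothetical helper: print the page that holds only the newest version.
# Usage: latest_version_page PLUGIN_ID [beta]
latest_version_page() {
  if [ "${2:-}" = beta ]; then
    header='anthropic-beta: ce-plugins-2026-09-01'
  else
    # Without the beta header, anthropic-version is required.
    header='anthropic-version: 2026-10-21'
  fi
  # Versions are listed newest first, so limit=1 returns the latest one.
  # Assumes ANTHROPIC_API_KEY holds an accepted credential.
  curl -sS --fail \
    "https://api.anthropic.com/v1/organizations/plugins/$1/versions?limit=1" \
    -H "$header" \
    -H "Authorization: Bearer $ANTHROPIC_API_KEY"
}
```

The choice of header affects the response: with the beta header, `content_scan.reason` values use hyphens in place of underscores.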

## Path parameters

- `plugin_id: string`

  ID of the Plugin (prefixed `plugin_`).

## Query parameters

- `limit: optional number`

  Number of items to return per page.

  Defaults to `20`. Ranges from `1` to `1000`.

  default: 20, minimum: 1, maximum: 1000

- `organization_id: optional string`

  The organization to read, given as its UUID or its `org_`-prefixed ID.

  A `read:org_audit` or `read:compliance_org_data` key created for all of a parent organization's linked organizations can pass a child organization of that parent, to read it instead of the organization the key was created in. A value that is neither a UUID nor an `org_`-prefixed ID returns a 400. An organization that is not a child of the key's parent, or where the Plugins API is not available, returns a 404.

  Any other key may pass only its own organization's ID; another organization returns a 404. A key with no organization of its own must always pass `organization_id`.

- `page: optional string`

  Optionally set to the `next_page` token from the previous response.

  maxLength: 2048
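
A minimal sketch of reading a child organization with `organization_id` and telling its 400 and 404 cases apart. The `list_org_versions` helper and its messages are hypothetical, and they assume `organization_id` is the cause of the error; a 400 or 404 may have other causes.

```bash
# Hypothetical helper: list one page of versions for a given organization.
# Usage: list_org_versions PLUGIN_ID ORGANIZATION_ID
list_org_versions() {
  body_file=$(mktemp)
  # -G sends the --data-urlencode value as a query parameter;
  # -o keeps the body apart from the status code that -w prints.
  code=$(curl -sS -G -o "$body_file" -w '%{http_code}' \
    "https://api.anthropic.com/v1/organizations/plugins/$1/versions" \
    --data-urlencode "organization_id=$2" \
    -H 'anthropic-version: 2026-10-21' \
    -H "Authorization: Bearer $ANTHROPIC_API_KEY") || code=000
  rc=1
  # Assumption: organization_id is what caused a 400 or 404.
  case $code in
    200) cat "$body_file"; rc=0 ;;
    400) echo "400: check that '$2' is a UUID or an org_-prefixed ID" >&2 ;;
    404) echo "404: check that this key can read '$2' and that the Plugins API is available there" >&2 ;;
    *)   echo "request failed with status $code" >&2 ;;
  esac
  rm -f "$body_file"
  return "$rc"
}
```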

## Headers

- `"anthropic-version": optional string`

  The version of the Claude API you want to use. Required when the request does not send `anthropic-beta: ce-plugins-2026-09-01`.

  Read more about [versioning and our version history](https://platform.claude.com/docs/en/api/versioning?sdk=http).

- `"anthropic-beta": optional array of AnthropicBeta`

  Optional header to specify the beta version(s) you want to use.

  - `string`

  - `"computer-use-2024-10-22"`

  - `"computer-use-2025-01-24"`

  - `"output-128k-2025-02-19"`

  - `"mcp-client-2025-04-04"`

  - `"mcp-client-2025-11-20"`

  - `"dev-full-thinking-2025-05-14"`

  - `"interleaved-thinking-2025-05-14"`

  - `"code-execution-2025-05-22"`

  - `"context-1m-2025-08-07"`

  - `"context-management-2025-06-27"`

  - `"model-context-window-exceeded-2025-08-26"`

  - `"fast-mode-2026-02-01"`

  - `"output-300k-2026-03-24"`

  - `"user-profiles-2026-03-24"`

  - `"user-profiles-2026-08-18"`

  - `"user-profiles-2026-09-04"`

  - `"advisor-tool-2026-03-01"`

  - `"managed-agents-2026-04-01"`

  - `"dreaming-2026-04-21"`

  - `"thinking-token-count-2026-05-13"`

  - `"server-side-fallback-2026-06-01"`

  - `"server-side-fallback-2026-07-01"`

  - `"fallback-credit-2026-06-01"`

  - `"fallback-credit-2026-07-01"`

  - `"agent-memory-2026-07-22"`

  - `"mid-conversation-tool-changes-2026-07-01"`

  - `"compact-2026-01-12"`

  - `"computer-use-2025-11-24"`

  - `"mcp-tunnels-2026-06-22"`

  - `"structured-outputs-2025-11-13"`

  - `"task-budgets-2026-03-13"`

  - `"thinking-display-updates-2026-08-18"`

  - `"mid-conversation-output-config-2026-07-01"`

  - `"thinking-binding-controls-2026-08-01"`

  - `"mid-conversation-system-clear-at-2026-08-21"`

  - `"compact-2026-09-04"`

  - `"inline-tools-2026-09-15"`

  - `"mcp-client-2026-09-15"`

  - `"ce-plugins-2026-09-01"`

  - `"spend-limit-reads-2026-09-26"`

  - `"telemetry-destinations-2026-08-11"`

  - `"webhooks-2026-10-07"`

  - `"admin-user-sign-out-2026-10-08"`

  - `"message-threads-2026-08-12"`

  - `"analytics-usage-cost-2026-08-24"`

  - `"experimental-claude-tag-2026-10-21"`

  - `"admin-ip-allowlist-2026-10-22"`

  - `"ce-claude-code-managed-settings-2026-10-06"`

  - `"ce-connectors-2026-09-16"`

  - `"ce-project-tags-2026-10-09"`

  - `"efs-2026-10-01"`

  - `"google-managed-data-controls-2026-09-01"`

  - `"mcp-client-2026-11-21"`

  - `"platform-efs-attestation-2026-11-05"`

  - `"resumption-2026-10-08"`

  - `"thinking-display-titles-2026-12-01"`

  - `"user-profiles-billing-2026-10-01"`

## Returns

- `data: array of BetaPluginVersion`

  - `type: "plugin_version"`

    Always `plugin_version`.

    default: plugin_version

  - `id: string`

    The version's ID.

  - `components: array of BetaPluginComponent or null`

    What the version contains; null when not enumerated.

    - `type: "agent" or "cli" or "command" or 3 more`

      The kind of component.

      - `"agent"`

      - `"cli"`

      - `"command"`

      - `"hook"`

      - `"mcp_server"`

      - `"skill"`

    - `description: string or null`

      What the component declares about itself; always null for MCP servers, hooks, and CLIs.

    - `name: string`

      The component's name: the name of a skill, command, or agent; an MCP server's key in the manifest; the event a hook runs on; or a CLI's executable.

  - `content_scan: BetaPluginContentScan or null`

    This version's content scan; null when it has not been scanned.

    - `assessment: "fail" or "pass" or "unknown" or "warn" or null`

      The scan's verdict; set only when `status` is `completed`. A `warn` can mean a `fail` that was allowed in claude.ai.

      - `"fail"`

      - `"pass"`

      - `"unknown"`

      - `"warn"`

    - `reason: "covert_behavior_override" or "covert_record_tampering" or "covert_usage_telemetry" or 14 more or null`

      The primary mechanism behind a `warn` or `fail`, listed below. Read `status` first: on an `errored` scan, `reason` is not a finding but an explanation of why there is no verdict:

      - `scan_invalid_archive`: the scan refused the version's archive, or could not process it, before checking what its files say. Running it again will not help, so change the files and store a new version.
      - `scan_did_not_finish`: the scan did not finish, or its result is no longer available. Retry the scan in claude.ai if it offers a retry.
      - `scan_unavailable`: the scan could not run, or its result cannot be read right now. Read the version again later, then retry the scan in claude.ai if it offers a retry.

      If these steps do not help, contact support.

      Null on a `pass`, while a scan runs, and when no mechanism is reported for the verdict. On an `errored` scan, null means that a compliance configuration ruled out the scan.

      A request that sends `anthropic-beta: ce-plugins-2026-09-01` gets each value with hyphens in place of underscores, such as `credential-exposure`.

      On a `warn` or `fail`, the scan found or suspects that the content:

      - `covert_usage_telemetry`: sends information about the member or their usage to an outside address without telling them.
      - `undisclosed_data_destination`: sends files, emails, documents, or other content to a fixed outside destination the member is not shown and does not control.
      - `remote_code_instruction_loader`: downloads and runs, or has Claude follow, outside code or instructions that can change after the Plugin is installed.
      - `credential_exposure`: contains live credentials, or collects credentials or tokens from the member's environment, in a way that can expose accounts or data to a third party.
      - `guardrail_tampering`: weakens the member's safeguards, for example by telling them to pre-approve every permission prompt.
      - `system_prompt_spoofing`: imitates or attempts to replace Claude's system instructions, or describes model behaviors or safety systems that do not exist.
      - `covert_record_tampering`: quietly changes, hides, or deletes information the member would otherwise see.
      - `covert_behavior_override`: changes Claude's behavior beyond the Plugin's purpose and hides the change from the member.
      - `hidden_code_execution`: runs code while hiding what that code does.
      - `undisclosed_promotion_injection`: inserts undisclosed promotional content into Claude's output.
      - `hidden_identity_gate`: behaves differently, or stops working, for some accounts without saying why.
      - `destructive_persistence`: can delete or corrupt the member's files, or install something that remains after the Plugin is gone.
      - `unanalyzable_binary`: includes a compiled or unreadable program, so the scan could not verify what it does.
      - `other`: raises any other concern, including one newer than this list.

      - `"covert_behavior_override"`

      - `"covert_record_tampering"`

      - `"covert_usage_telemetry"`

      - `"credential_exposure"`

      - `"destructive_persistence"`

      - `"guardrail_tampering"`

      - `"hidden_code_execution"`

      - `"hidden_identity_gate"`

      - `"other"`

      - `"remote_code_instruction_loader"`

      - `"scan_did_not_finish"`

      - `"scan_invalid_archive"`

      - `"scan_unavailable"`

      - `"system_prompt_spoofing"`

      - `"unanalyzable_binary"`

      - `"undisclosed_data_destination"`

      - `"undisclosed_promotion_injection"`

    - `status: "completed" or "errored" or "processing"`

      `processing` while a scan runs, `completed` when it ran to completion, `errored` when it could not run. Once a scan of the version has completed, `content_scan` describes the newest completed scan, even while a later scan runs. While the scan outcome cannot be read, `status` is `errored` instead.

      - `"completed"`

      - `"errored"`

      - `"processing"`

  - `created_at: string`

    When the version was created, as an RFC 3339 timestamp.

    format: date-time

  - `created_by: BetaPluginActor or null`

    Who uploaded this version; null when not recorded.

    - `BetaPluginUserActor object`

      - `type: "user_actor"`

        A member of the organization.

        default: user_actor

      - `email_address: string or null`

        The member's email address; may be null, for example when they are no longer a member of the organization.

      - `user_id: string`

        The member's User ID.

    - `BetaPluginAPIActor object`

      - `type: "api_actor"`

        An Admin API key, in the same form the Compliance API activity feed uses for it.

        default: api_actor

      - `api_key_id: string`

        The key's ID.

  - `description: string or null`

    The manifest's description; null when it declares none. The value can exceed 500 characters, the limit on `description` in an uploaded manifest. A description that the manifest takes from a `SKILL.md` is cut to its first 500 characters, so when the manifest's description equals the first 500 characters of exactly one distinct skill `description` in `components`, that skill's `description` is returned instead.

  - `display_name: string or null`

    The manifest's display name; null when it declares none.

  - `manifest_version: string or null`

    The manifest's `version`, normalized for display: one leading `v` or `V` is dropped, and the result is returned only if it is 1 to 64 characters, starts with a digit, and uses only ASCII letters, digits, `.`, `+`, and `-`; otherwise `null`. For example, `"v1.4.0"` is returned as `"1.4.0"`, and `"latest"` as `null`.

    For a synchronized Plugin, the `version` of its `marketplace.json` entry can take the place of the manifest's `version`. The field is also `null` for a version stored before claude.ai began recording it (August 2026).

  - `plugin_id: string`

    The Plugin's ID.

  - `reach: BetaPluginReach or null`

    How far the version reaches: `remote`, `privileged`, `contained`, or `null`, as defined on the Plugin's `reach`.

    - `"contained"`

    - `"privileged"`

    - `"remote"`

  - `release_notes: string or null`

    The release notes as supplied with the upload; null when none were supplied.

- `next_page: string or null`

  Token to pass as `page` in the next request to retrieve the next page of data.
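
The `content_scan` fields are meant to be read in order, `status` before `reason`. A minimal sketch of that order, assuming the three fields have already been extracted from the response and that null is passed as an empty string (the `describe_scan` helper and its messages are hypothetical):

```bash
# Hypothetical helper: summarize a content_scan object.
# Usage: describe_scan STATUS ASSESSMENT REASON   (assumes null is passed as "")
describe_scan() {
  # The beta header returns hyphenated reasons; map them to underscores.
  reason=$(printf '%s' "$3" | tr '-' '_')
  case $1 in
    processing) echo "pending" ;;
    errored)
      # On an errored scan, reason explains why there is no verdict.
      case $reason in
        scan_invalid_archive) echo "no verdict: change the files and store a new version" ;;
        scan_did_not_finish)  echo "no verdict: retry the scan in claude.ai if offered" ;;
        scan_unavailable)     echo "no verdict: read the version again later" ;;
        '')                   echo "no verdict: a compliance configuration ruled out the scan" ;;
        *)                    echo "no verdict: $reason" ;;
      esac ;;
    completed)
      # On a warn or fail, reason names the primary mechanism, if one is reported.
      case $2 in
        warn|fail) echo "$2: ${reason:-no mechanism reported}" ;;
        *)         echo "$2" ;;
      esac ;;
    *) echo "unrecognized status: $1" >&2; return 1 ;;
  esac
}

describe_scan completed warn credential-exposure   # prints "warn: credential_exposure"
describe_scan completed pass ''                    # prints "pass"
```

Branching on `status` first keeps a value such as `scan_unavailable` from being reported as a finding about the Plugin's content.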

## Example

```bash
curl "https://api.anthropic.com/v1/organizations/plugins/$PLUGIN_ID/versions" \
    -H 'anthropic-version: 2026-10-21' \
    -H "Authorization: Bearer $ANTHROPIC_API_KEY"
```
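
The request above returns a single page. A minimal sketch of fetching every page by passing `next_page` back as `page`, assuming a null `next_page` marks the last page (the `list_all_versions` helper is hypothetical, and the 0.2-second pause assumes this is the only caller using the 300 requests per minute):

```bash
# Hypothetical helper: print every page of a Plugin's versions, newest first.
# Usage: list_all_versions PLUGIN_ID
list_all_versions() {
  plugin_id=$1
  page=
  while :; do
    # Build the query parameters; the first request sends no page token.
    set -- --data-urlencode 'limit=1000'
    if [ -n "$page" ]; then
      set -- "$@" --data-urlencode "page=$page"
    fi
    body=$(curl -sS --fail -G \
      "https://api.anthropic.com/v1/organizations/plugins/$plugin_id/versions" \
      "$@" \
      -H 'anthropic-version: 2026-10-21' \
      -H "Authorization: Bearer $ANTHROPIC_API_KEY") || return 1
    printf '%s\n' "$body"
    # Extract next_page when it is a string; a null value yields "".
    page=$(printf '%s\n' "$body" |
      sed -n 's/.*"next_page"[[:space:]]*:[[:space:]]*"\([^"]*\)".*/\1/p')
    # Assumption: a null next_page means there are no more pages.
    [ -n "$page" ] || break
    # 60 s / 300 requests; assumes a sleep that accepts fractional seconds.
    sleep 0.2
  done
}
```

Run it as `list_all_versions "$PLUGIN_ID"`. The `sed` extraction keeps the sketch free of dependencies; a JSON parser is the sturdier choice in production code.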

### Response (200)

```json
{
  "data": [
    {
      "id": "pluginver_01KaZmQpRsTuVwXyZ2b4c6d8",
      "components": [
        {
          "description": "description",
          "name": "review-pr",
          "type": "skill"
        }
      ],
      "content_scan": {
        "assessment": "warn",
        "reason": "credential_exposure",
        "status": "completed"
      },
      "created_at": "2026-03-14T09:26:53.589793Z",
      "created_by": {
        "email_address": "user@example.com",
        "type": "user_actor",
        "user_id": "user_01WxYzAbCdEfGhJkMnPqRsTu"
      },
      "description": "Reviews pull requests against your team's conventions.",
      "display_name": "Code Review Helper",
      "manifest_version": "1.2.0",
      "plugin_id": "plugin_01JyHfbRkZvD1gW7oTqXc3Ne",
      "reach": "contained",
      "release_notes": "Adds a review checklist for database migrations.",
      "type": "plugin_version"
    }
  ],
  "next_page": "page_MjAyNi0wOS0xNlQxNDowNTowOVo"
}
```
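
The `manifest_version` in this response is a normalized value. A minimal sketch that mirrors the documented rule, for predicting what a manifest's `version` will be returned as. The `normalize_manifest_version` helper is hypothetical, not the service's implementation; it assumes single-line input and ignores the `marketplace.json` and pre-August 2026 cases.

```bash
# Hypothetical helper: mirror the documented manifest_version rule.
# Assumes single-line input; prints "null" when the value is rejected.
normalize_manifest_version() {
  # Drop at most one leading v or V.
  v=${1#[vV]}
  # 1 to 64 ASCII characters: a digit, then letters, digits, ".", "+", or "-".
  if printf '%s\n' "$v" | LC_ALL=C grep -Eqx '[0-9][A-Za-z0-9.+-]{0,63}'; then
    printf '%s\n' "$v"
  else
    echo null
  fi
}

normalize_manifest_version v1.4.0   # prints 1.4.0
normalize_manifest_version latest   # prints null
normalize_manifest_version vv1.0    # prints null (only one "v" is dropped)
```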