---
title: List Plugins
url: https://platform.claude.com/docs/en/api/beta/organization/plugins/list
---

# List Plugins

**GET** `/v1/organizations/plugins`

List the Plugins created under the organization, newest first: those in the
organization's own plugin marketplaces and those in members' personal plugin
marketplaces.

Plugins in members' personal marketplaces are listed with the same detail as the
organization's own, and their files can be downloaded through the version archive
endpoint. Those downloads can be recorded on the Compliance API activity feed; the
version archive endpoint's documentation describes when.

**Accepted credentials:** an Admin API key with the `read:plugins` or `read:org_audit` scope, or a Compliance Access Key with the `read:compliance_org_data` scope. The `read:compliance_org_data` scope is accepted only while the Compliance API is enabled.

**Rate limit:** 300 requests per minute for the organization the key was created in (the parent organization, if the key has no organization of its own), shared by all Plugins API `GET` and validation requests.
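
Because the limit is shared, a script has to leave room for other callers. A minimal pacing sketch, assuming requests are spread evenly across the minute and that `sleep` accepts fractional seconds (GNU and BSD versions do); `pace_ms`, `paced_get`, and the caller count are hypothetical and not part of the API.

```bash
RATE_LIMIT_PER_MINUTE=300

# Hypothetical helper: milliseconds each caller waits between requests,
# assuming $1 callers split the shared limit evenly.
pace_ms() {
  echo $(( 60000 * $1 / RATE_LIMIT_PER_MINUTE ))
}

# Hypothetical helper: wait one interval, then pass the remaining arguments to curl.
paced_get() {
  local ms
  ms=$(pace_ms "$1")
  shift
  # Assumption: sleep accepts fractional seconds such as 0.200.
  sleep "$(printf '%d.%03d' $((ms / 1000)) $((ms % 1000)))"
  curl -sS "$@"
}
```

A single caller waits 200 ms between requests; three callers sharing the limit wait 600 ms each.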

The `anthropic-beta: ce-plugins-2026-09-01` header is accepted but not required. A request without it must send `anthropic-version`. The Plugins API is available to Claude Enterprise organizations only. It is not available to Claude Platform (Claude Console) organizations, or to organizations with HIPAA readiness enabled.
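
A minimal sketch of the two header choices: `anthropic-version` on its own, or `anthropic-version` with the beta header. The function name `list_plugins` and its `beta`/`version` argument are hypothetical; the header values come from this page.

```bash
# Hypothetical helper: list Plugins with or without the beta header.
list_plugins() {
  local headers=(-H 'anthropic-version: 2026-10-21')
  case "$1" in
    # The beta header is accepted but not required.
    beta) headers+=(-H 'anthropic-beta: ce-plugins-2026-09-01') ;;
    # Without the beta header, anthropic-version is required.
    version) ;;
    *) echo 'usage: list_plugins beta|version' >&2; return 2 ;;
  esac
  curl -sS https://api.anthropic.com/v1/organizations/plugins \
      "${headers[@]}" \
      -H "Authorization: Bearer $ANTHROPIC_API_KEY"
}
```

The choice affects the response: with the beta header, `content_scan.reason` values use hyphens in place of underscores.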

## Query parameters

- `"created_at[gt]": optional string`

  Only Plugins created after this RFC 3339 timestamp. Can be combined with the other `created_at` bounds.

  format: date-time

- `"created_at[gte]": optional string`

  Only Plugins created at or after this RFC 3339 timestamp. Can be combined with the other `created_at` bounds.

  format: date-time

- `"created_at[lt]": optional string`

  Only Plugins created before this RFC 3339 timestamp. Can be combined with the other `created_at` bounds.

  format: date-time

- `"created_at[lte]": optional string`

  Only Plugins created at or before this RFC 3339 timestamp. Can be combined with the other `created_at` bounds.

  format: date-time

- `limit: optional number`

  Number of items to return per page.

  Defaults to `20`. Ranges from `1` to `100`.

  default: 20, minimum: 1, maximum: 100

- `marketplace_id: optional string`

  Only Plugins in this plugin marketplace (prefixed `marketplace_`).

- `organization_id: optional string`

  The organization to read, given as its UUID or its `org_`-prefixed ID. A value that is neither returns a 400.

  A `read:org_audit` or `read:compliance_org_data` key created for all of a parent organization's linked organizations can pass a child organization of that parent, which is read instead of the organization the key was created in. An organization that is not a child of the key's parent, or where the Plugins API is not available, returns a 404.

  Any other key may pass only its own organization's ID; another organization returns a 404. A key with no organization of its own must always pass `organization_id`.

- `owner_type: optional BetaPluginOwnerType`

  `organization` for Plugins in the organization's plugin marketplaces, `user` for Plugins in members' personal plugin marketplaces.

  - `"organization"`

  - `"user"`

- `owner_user_id: optional string`

  Only Plugins in this member's personal plugin marketplaces (prefixed `user_`); a removed member's ID is accepted.

- `page: optional string`

  Optionally set to the `next_page` token from the previous response.

  maxLength: 2048
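
A minimal sketch combining several of these parameters to list one member's personal Plugins created in a time window. The function name `list_member_plugins` and its argument order are hypothetical; the parameter names come from the list above.

```bash
# Hypothetical helper.
# $1: user ID, $2: window start (inclusive), $3: window end (exclusive),
# $4: optional organization ID.
list_member_plugins() {
  # -G sends the data as a query string; -g turns off curl's [] URL globbing;
  # --data-urlencode encodes each value, including a "+" in a UTC offset.
  curl -sS -G -g https://api.anthropic.com/v1/organizations/plugins \
      -H 'anthropic-version: 2026-10-21' \
      -H "Authorization: Bearer $ANTHROPIC_API_KEY" \
      --data-urlencode 'owner_type=user' \
      --data-urlencode "owner_user_id=$1" \
      --data-urlencode "created_at[gte]=$2" \
      --data-urlencode "created_at[lt]=$3" \
      --data-urlencode 'limit=100' \
      ${4:+--data-urlencode "organization_id=$4"}
}
```

For example, `list_member_plugins user_01WxYzAbCdEfGhJkMnPqRsTu 2026-03-01T00:00:00Z 2026-04-01T00:00:00Z` requests March 2026. Pairing `[gte]` with `[lt]` lets consecutive windows meet without overlapping.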

## Headers

- `"anthropic-version": optional string`

  The version of the Claude API you want to use.

  Read more about [versioning and our version history](https://platform.claude.com/docs/en/api/versioning?sdk=http).

- `"anthropic-beta": optional array of AnthropicBeta`

  Optional header to specify the beta version(s) you want to use.

  - `string`

  - `"computer-use-2024-10-22"`

  - `"computer-use-2025-01-24"`

  - `"output-128k-2025-02-19"`

  - `"mcp-client-2025-04-04"`

  - `"mcp-client-2025-11-20"`

  - `"dev-full-thinking-2025-05-14"`

  - `"interleaved-thinking-2025-05-14"`

  - `"code-execution-2025-05-22"`

  - `"context-1m-2025-08-07"`

  - `"context-management-2025-06-27"`

  - `"model-context-window-exceeded-2025-08-26"`

  - `"fast-mode-2026-02-01"`

  - `"output-300k-2026-03-24"`

  - `"user-profiles-2026-03-24"`

  - `"user-profiles-2026-08-18"`

  - `"user-profiles-2026-09-04"`

  - `"advisor-tool-2026-03-01"`

  - `"managed-agents-2026-04-01"`

  - `"dreaming-2026-04-21"`

  - `"thinking-token-count-2026-05-13"`

  - `"server-side-fallback-2026-06-01"`

  - `"server-side-fallback-2026-07-01"`

  - `"fallback-credit-2026-06-01"`

  - `"fallback-credit-2026-07-01"`

  - `"agent-memory-2026-07-22"`

  - `"mid-conversation-tool-changes-2026-07-01"`

  - `"compact-2026-01-12"`

  - `"computer-use-2025-11-24"`

  - `"mcp-tunnels-2026-06-22"`

  - `"structured-outputs-2025-11-13"`

  - `"task-budgets-2026-03-13"`

  - `"thinking-display-updates-2026-08-18"`

  - `"mid-conversation-output-config-2026-07-01"`

  - `"thinking-binding-controls-2026-08-01"`

  - `"mid-conversation-system-clear-at-2026-08-21"`

  - `"compact-2026-09-04"`

  - `"inline-tools-2026-09-15"`

  - `"mcp-client-2026-09-15"`

  - `"ce-plugins-2026-09-01"`

  - `"spend-limit-reads-2026-09-26"`

  - `"telemetry-destinations-2026-08-11"`

  - `"webhooks-2026-10-07"`

  - `"admin-user-sign-out-2026-10-08"`

  - `"message-threads-2026-08-12"`

  - `"analytics-usage-cost-2026-08-24"`

  - `"experimental-claude-tag-2026-10-21"`

  - `"admin-ip-allowlist-2026-10-22"`

  - `"ce-claude-code-managed-settings-2026-10-06"`

  - `"ce-connectors-2026-09-16"`

  - `"ce-project-tags-2026-10-09"`

  - `"efs-2026-10-01"`

  - `"google-managed-data-controls-2026-09-01"`

  - `"mcp-client-2026-11-21"`

  - `"platform-efs-attestation-2026-11-05"`

  - `"resumption-2026-10-08"`

  - `"thinking-display-titles-2026-12-01"`

  - `"user-profiles-billing-2026-10-01"`

## Returns

- `data: array of BetaPlugin`

  - `type: "plugin"`

    Always `plugin`.

    default: plugin

  - `id: string`

    The Plugin's ID.

  - `components: array of BetaPluginComponent or null`

    What the served version contains; null when not enumerated.

    - `type: "agent" or "cli" or "command" or 3 more`

      The kind of component.

      - `"agent"`

      - `"cli"`

      - `"command"`

      - `"hook"`

      - `"mcp_server"`

      - `"skill"`

    - `description: string or null`

      What the component declares about itself; always null for MCP servers, hooks, and CLIs.

    - `name: string`

      The component's name: a skill's, command's or agent's name, an MCP server's key in the manifest, the event a hook runs on, or a CLI's executable.

  - `content_scan: BetaPluginContentScan or null`

    The served version's content scan; null when it has not been scanned.

    - `assessment: "fail" or "pass" or "unknown" or "warn" or null`

      The scan's verdict; set only when `status` is `completed`. A `warn` can mean a `fail` that was allowed in claude.ai.

      - `"fail"`

      - `"pass"`

      - `"unknown"`

      - `"warn"`

    - `reason: "covert_behavior_override" or "covert_record_tampering" or "covert_usage_telemetry" or 14 more or null`

      The primary mechanism behind a `warn` or `fail`, listed below. Null on a `pass`, while a scan runs, and when no mechanism is reported for the verdict. A request that sends `anthropic-beta: ce-plugins-2026-09-01` gets each value with hyphens in place of underscores, such as `credential-exposure`.

      Read `status` first. On an `errored` scan, `reason` is not a finding; it explains why there is no verdict:

      - `scan_invalid_archive`: the scan refused the version's archive, or could not process it, before checking what its files say. Running it again will not help, so change the files and store a new version.
      - `scan_did_not_finish`: the scan did not finish, or its result is no longer available. Retry the scan in claude.ai if it offers a retry.
      - `scan_unavailable`: the scan could not run, or its result cannot be read right now. Read the version again later, then retry the scan in claude.ai if it offers a retry.
      - null: a compliance configuration ruled out the scan.

      If these steps do not help, contact support.

      On a `warn` or `fail`, the scan found or suspects that the content:

      - `covert_usage_telemetry`: sends information about the member or their usage to an outside address without telling them.
      - `undisclosed_data_destination`: sends files, emails, documents, or other content to a fixed outside destination the member is not shown and does not control.
      - `remote_code_instruction_loader`: downloads and runs, or has Claude follow, outside code or instructions that can change after the Plugin is installed.
      - `credential_exposure`: contains live credentials, or collects credentials or tokens from the member's environment, in a way that can expose accounts or data to a third party.
      - `guardrail_tampering`: weakens the member's safeguards, for example by telling them to pre-approve every permission prompt.
      - `system_prompt_spoofing`: imitates or attempts to replace Claude's system instructions, or describes model behaviors or safety systems that do not exist.
      - `covert_record_tampering`: quietly changes, hides, or deletes information the member would otherwise see.
      - `covert_behavior_override`: changes Claude's behavior beyond the Plugin's purpose and hides the change from the member.
      - `hidden_code_execution`: runs code while hiding what that code does.
      - `undisclosed_promotion_injection`: inserts undisclosed promotional content into Claude's output.
      - `hidden_identity_gate`: behaves differently, or stops working, for some accounts without saying why.
      - `destructive_persistence`: can delete or corrupt the member's files, or install something that remains after the Plugin is gone.
      - `unanalyzable_binary`: includes a compiled or unreadable program, so the scan could not verify what it does.
      - `other`: raises any other concern, including one newer than this list.

      - `"covert_behavior_override"`

      - `"covert_record_tampering"`

      - `"covert_usage_telemetry"`

      - `"credential_exposure"`

      - `"destructive_persistence"`

      - `"guardrail_tampering"`

      - `"hidden_code_execution"`

      - `"hidden_identity_gate"`

      - `"other"`

      - `"remote_code_instruction_loader"`

      - `"scan_did_not_finish"`

      - `"scan_invalid_archive"`

      - `"scan_unavailable"`

      - `"system_prompt_spoofing"`

      - `"unanalyzable_binary"`

      - `"undisclosed_data_destination"`

      - `"undisclosed_promotion_injection"`

    - `status: "completed" or "errored" or "processing"`

      `processing` while a scan runs, `completed` when it ran to completion, `errored` when it could not run. Once a scan of the version has completed, `content_scan` describes the newest completed scan, even while a later scan runs. While the scan outcome cannot be read, `status` is `errored` instead.

      - `"completed"`

      - `"errored"`

      - `"processing"`

  - `created_at: string`

    When the Plugin was created, as an RFC 3339 timestamp.

    format: date-time

  - `created_by: BetaPluginActor or null`

    Who created the Plugin; null when no creator is recorded.

    - `BetaPluginUserActor object`

      - `type: "user_actor"`

        A member of the organization.

        default: user_actor

      - `email_address: string or null`

        The member's email address; may be null, for example when they are no longer a member of the organization.

      - `user_id: string`

        The member's User ID.

    - `BetaPluginAPIActor object`

      - `type: "api_actor"`

        An Admin API key, in the same form the Compliance API activity feed uses for it.

        default: api_actor

      - `api_key_id: string`

        The key's ID.

  - `description: string or null`

    The served version's description.

  - `display_name: string or null`

    The served version's display name.

  - `latest_version_id: string`

    The ID of the newest version.

  - `manifest_version: string or null`

    The served version's manifest `version`, normalized for display, or `null` (the Plugin Version's `manifest_version` says how and when).

  - `marketplace_id: string`

    The ID of the plugin marketplace the Plugin lives in.

  - `name: string`

    Lowercase identifier, unique within its plugin marketplace. Fixed for an organization-owned Plugin's lifetime; a member-owned Plugin's name changes when its owner renames it in claude.ai, while its `id` stays the same.

  - `organization_installation_preference: BetaPluginInstallationPreference or null`

    Organization-owned Plugin: the organization-wide installation setting, which is either the Plugin's own setting or its plugin marketplace's default. Every member gets it unless an RBAC Group they belong to holds its own setting. Null for a member-owned Plugin, which has shares instead. One of `required`, `auto_install`, `available`, `not_available`; a value this API does not yet name is returned as stored.

    - `"auto_install"`

    - `"available"`

    - `"not_available"`

    - `"required"`

  - `organization_installation_preference_inherited: boolean or null`

    Organization-owned Plugin: true while it has no organization-wide setting of its own and `organization_installation_preference` is its plugin marketplace's default. Null for a member-owned Plugin.

  - `owner: BetaPluginOwner`

    Who owns the Plugin: the organization, or the member whose personal plugin marketplace it lives in.

    - `BetaPluginOwnerOrganization object`

      - `type: "organization"`

        The Plugin lives in a plugin marketplace the organization owns.

        default: organization

    - `BetaPluginOwnerUser object`

      - `type: "user"`

        The Plugin lives in one member's personal plugin marketplace.

        default: user

      - `user_id: string`

        The member's User ID.

  - `reach: BetaPluginReach or null`

    How far the served version reaches, or `null` if it is not classified.

    `remote` means it declares an MCP server or a CLI, or something that counts as one. `privileged` means it is not `remote` and any of the following holds:

    - It declares a hook (of any type, even one that posts to a URL), monitor, language server, Claude Code workflow (any file in a `workflows/` folder at its root counts as one), or settings.
    - It has a skill, command, or other Markdown file whose frontmatter pre-approves tools (`allowed-tools` with any value other than an empty one or one that names only `AskUserQuestion`, `TodoWrite`, and `ToolSearch`).
    - The text of any of its skills or commands contains a shell command marked with `!`, because Claude Code can run such a command when it loads that text. The same is true of text that could become such a command when an argument or a plugin option is filled in. Text in other Markdown files can count too, for example in any file named `SKILL.md`, or in every Markdown file if the server cannot tell which ones Claude Code would load.

    Otherwise it is `contained`.

    If the frontmatter or text of a skill, command, or other Markdown file that could change the value could not be read, or was past a size limit, the value is `null` or `privileged` (or `remote`, if something else the version declares makes it `remote`), not `contained`.

    The value is normally worked out when a version is stored, under the rules of that time. An older version can therefore be `null`; `contained` where the same files stored today would be `privileged`, `remote`, or `null`; or `privileged` where they would be `contained` or `remote`.

    - `"contained"`

    - `"privileged"`

    - `"remote"`

  - `served_version_id: string`

    The ID of the version claude.ai serves to members.

  - `served_version_pinned: boolean`

    True once the served version has been pinned, through Update Plugin or in claude.ai. While false, a new version normally becomes the served version when it is stored. While the newest version is not the served version, as when a version saved in claude.ai is waiting for its content scan, `served_version_id` differs from `latest_version_id`.

  - `updated_at: string`

    RFC 3339 timestamp. It is updated on a served-version change (including pinning an unpinned Plugin to the version it already serves) and, normally, on a new version. A version saved in claude.ai that waits for its content scan updates it when that version becomes the served version, and not necessarily when it is stored. A change to the Plugin's installation settings or shares does not update it.

    format: date-time

- `next_page: string or null`

  Token to pass as `page` in the next request to retrieve the next page of data. A page may hold fewer than `limit` Plugins, even none, while this is set; keep following it until it is null.
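
A minimal pagination sketch that follows `next_page` until it is null and does not stop on a short or empty page. The function name `list_all_plugin_pages` is hypothetical, and the `sed` extraction assumes the key and its token sit on one line and that the token contains no quotes; a JSON parser is the safer choice outside a quick script.

```bash
# Hypothetical helper: print every page of the response, in order.
list_all_plugin_pages() {
  local page="" body
  while :; do
    # -f makes curl exit non-zero on an HTTP error, which ends the loop.
    body=$(curl -sSf -G https://api.anthropic.com/v1/organizations/plugins \
        -H 'anthropic-version: 2026-10-21' \
        -H "Authorization: Bearer $ANTHROPIC_API_KEY" \
        --data-urlencode 'limit=100' \
        ${page:+--data-urlencode "page=$page"}) || return 1
    printf '%s\n' "$body"
    # Assumption: the token has no quotes. A null next_page does not match,
    # so page becomes empty.
    page=$(printf '%s\n' "$body" | sed -n 's/.*"next_page": *"\([^"]*\)".*/\1/p')
    [ -n "$page" ] || break
  done
}
```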

## Example

```bash
curl https://api.anthropic.com/v1/organizations/plugins \
    -H 'anthropic-version: 2026-10-21' \
    -H "Authorization: Bearer $ANTHROPIC_API_KEY"
```

### Response (200)

```json
{
  "data": [
    {
      "id": "plugin_01JyHfbRkZvD1gW7oTqXc3Ne",
      "components": [
        {
          "description": "description",
          "name": "review-pr",
          "type": "skill"
        }
      ],
      "content_scan": {
        "assessment": "warn",
        "reason": "credential_exposure",
        "status": "completed"
      },
      "created_at": "2026-03-14T09:26:53.589793Z",
      "created_by": {
        "email_address": "user@example.com",
        "type": "user_actor",
        "user_id": "user_01WxYzAbCdEfGhJkMnPqRsTu"
      },
      "description": "Reviews pull requests against your team's conventions.",
      "display_name": "Code Review Helper",
      "latest_version_id": "pluginver_01KaZmQpRsTuVwXyZ2b4c6d8",
      "manifest_version": "1.2.0",
      "marketplace_id": "marketplace_01HxQ3v9KpZ2mTn8RwLc4Ys7",
      "name": "code-review-helper",
      "organization_installation_preference": "auto_install",
      "organization_installation_preference_inherited": true,
      "owner": {
        "type": "organization"
      },
      "reach": "contained",
      "served_version_id": "pluginver_01K9wPcHd4Rm2Tx8Vq6Ln3Sb",
      "served_version_pinned": true,
      "type": "plugin",
      "updated_at": "2026-03-14T09:26:53.589793Z"
    }
  ],
  "next_page": "page_MjAyNi0wOS0xNlQxNDowNTowOVo"
}
```
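
The meaning of `content_scan.reason` depends on `status`, so the order of checks matters. A minimal sketch, assuming the three fields have already been extracted from the response and that a null field arrives as `null` or an empty string; the function name `scan_next_step` and its messages are hypothetical.

```bash
# Hypothetical helper. $1: status, $2: assessment, $3: reason.
scan_next_step() {
  local reason
  # The beta header returns hyphenated values; map them to underscores.
  reason=$(printf '%s' "$3" | tr '-' '_')
  # Assumption: a JSON null arrives as "null" or as an empty string.
  if [ "$reason" = "null" ]; then reason=""; fi
  case "$1" in
    processing) echo 'wait for the scan' ;;
    errored)
      # Here reason explains why there is no verdict; it is not a finding.
      case "$reason" in
        scan_invalid_archive) echo 'change the files and store a new version' ;;
        scan_did_not_finish) echo 'retry the scan in claude.ai if offered' ;;
        scan_unavailable) echo 'read the version again later' ;;
        '') echo 'scan ruled out by a compliance configuration' ;;
        *) echo "no verdict: $reason" ;;
      esac ;;
    completed)
      case "$2" in
        warn|fail) echo "review $2: ${reason:-no mechanism reported}" ;;
        *) echo "verdict: $2" ;;
      esac ;;
  esac
}

# Values from the response above; prints "review warn: credential_exposure"
scan_next_step completed warn credential_exposure
```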