---
title: List Project Tag Keys
url: https://platform.claude.com/docs/en/api/beta/organization/apps/project_tag_keys/list
---

# List Project Tag Keys

**GET** `/v1/organizations/apps/project_tag_keys`

List the organization's tag keys, newest first.

**Accepted credentials:** an organization-level Admin API key with the `read:project_tags` scope.

Every request must include the beta header `anthropic-beta: ce-project-tags-2026-10-09`. The SDKs and the `ant` CLI send it for you. A request without it, or from an organization that doesn't have access to project tags, returns `404`. The Admin API for project tags is in beta for eligible Claude Enterprise organizations. See [Before you begin](https://platform.claude.com/docs/en/manage-claude/project-tags?sdk=http#before-you-begin).

## Query parameters

- `include_archived: optional boolean`

  Whether to include archived tag keys. Defaults to `false`.

  default: false

- `limit: optional number`

  Number of items to return per page.

  Defaults to `20`. Ranges from `1` to `1000`.

  default: 20, minimum: 1, maximum: 1000

- `page: optional string`

  Cursor from the previous response's `next_page`. Send it with the same `include_archived` value as the request that returned it. If the values differ, the request returns `400`.

  maxLength: 1024
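
The parameters above can be checked locally before a request is sent. The following is a minimal sketch: `list_tag_keys` is a hypothetical helper name, and sending booleans as the literal strings `true` and `false` is an assumption.

```bash
# Hypothetical helper: list_tag_keys LIMIT INCLUDE_ARCHIVED [PAGE]
list_tag_keys() {
  local limit=$1 include_archived=$2 page=${3:-}

  # limit must be an integer from 1 to 1000.
  if ! [[ $limit =~ ^[1-9][0-9]{0,3}$ ]] || (( limit > 1000 )); then
    echo "limit must be an integer from 1 to 1000" >&2
    return 1
  fi

  # page has a maximum length of 1024.
  if (( ${#page} > 1024 )); then
    echo "page must be at most 1024 characters" >&2
    return 1
  fi

  # Assumption: booleans are sent as the literal strings true and false.
  local args=(
    --data-urlencode "limit=$limit"
    --data-urlencode "include_archived=$include_archived"
  )

  # Omit page entirely when requesting the first page.
  if [[ -n $page ]]; then
    args+=(--data-urlencode "page=$page")
  fi

  # -G moves the encoded parameters into the query string of a GET request.
  curl -sS -G https://api.anthropic.com/v1/organizations/apps/project_tag_keys \
    "${args[@]}" \
    -H 'anthropic-version: 2026-10-21' \
    -H 'anthropic-beta: ce-project-tags-2026-10-09' \
    -H "Authorization: Bearer $ANTHROPIC_API_KEY"
}
```

For example, `list_tag_keys 50 true` requests up to 50 tag keys, including archived ones. The cursor is opaque, so the sketch URL-encodes it rather than assuming it is safe to place in a URL as-is.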

## Headers

- `"anthropic-version": optional string`

  The version of the Claude API you want to use.

  For details, see [versioning and version history](https://platform.claude.com/docs/en/api/versioning?sdk=http).

- `"anthropic-beta": array of AnthropicBeta`

  This endpoint is in beta: requests must send `ce-project-tags-2026-10-09` in this header.

  - `string`

  - `"computer-use-2024-10-22"`

  - `"computer-use-2025-01-24"`

  - `"output-128k-2025-02-19"`

  - `"mcp-client-2025-04-04"`

  - `"mcp-client-2025-11-20"`

  - `"dev-full-thinking-2025-05-14"`

  - `"interleaved-thinking-2025-05-14"`

  - `"code-execution-2025-05-22"`

  - `"context-1m-2025-08-07"`

  - `"context-management-2025-06-27"`

  - `"model-context-window-exceeded-2025-08-26"`

  - `"fast-mode-2026-02-01"`

  - `"output-300k-2026-03-24"`

  - `"user-profiles-2026-03-24"`

  - `"user-profiles-2026-08-18"`

  - `"user-profiles-2026-09-04"`

  - `"advisor-tool-2026-03-01"`

  - `"managed-agents-2026-04-01"`

  - `"dreaming-2026-04-21"`

  - `"thinking-token-count-2026-05-13"`

  - `"server-side-fallback-2026-06-01"`

  - `"server-side-fallback-2026-07-01"`

  - `"fallback-credit-2026-06-01"`

  - `"fallback-credit-2026-07-01"`

  - `"agent-memory-2026-07-22"`

  - `"mid-conversation-tool-changes-2026-07-01"`

  - `"compact-2026-01-12"`

  - `"computer-use-2025-11-24"`

  - `"mcp-tunnels-2026-06-22"`

  - `"structured-outputs-2025-11-13"`

  - `"task-budgets-2026-03-13"`

  - `"thinking-display-updates-2026-08-18"`

  - `"mid-conversation-output-config-2026-07-01"`

  - `"thinking-binding-controls-2026-08-01"`

  - `"mid-conversation-system-clear-at-2026-08-21"`

  - `"compact-2026-09-04"`

  - `"inline-tools-2026-09-15"`

  - `"mcp-client-2026-09-15"`

  - `"ce-plugins-2026-09-01"`

  - `"spend-limit-reads-2026-09-26"`

  - `"telemetry-destinations-2026-08-11"`

  - `"webhooks-2026-10-07"`

  - `"admin-user-sign-out-2026-10-08"`

  - `"message-threads-2026-08-12"`

  - `"analytics-usage-cost-2026-08-24"`

  - `"experimental-claude-tag-2026-10-21"`

  - `"admin-ip-allowlist-2026-10-22"`

  - `"ce-claude-code-managed-settings-2026-10-06"`

  - `"ce-connectors-2026-09-16"`

  - `"ce-project-tags-2026-10-09"`

  - `"efs-2026-10-01"`

  - `"google-managed-data-controls-2026-09-01"`

  - `"mcp-client-2026-11-21"`

  - `"platform-efs-attestation-2026-11-05"`

  - `"resumption-2026-10-08"`

  - `"thinking-display-titles-2026-12-01"`

  - `"user-profiles-billing-2026-10-01"`
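
Because `anthropic-beta` is an array, a raw HTTP client may need to send the required value alongside others. The sketch below builds the header so the required value is always present. `beta_header` is a hypothetical helper, joining values with commas is an assumption, and the second value in the usage line is only an illustration taken from the list above.

```bash
# Hypothetical helper: beta_header [EXTRA_BETA ...]
beta_header() {
  local required="ce-project-tags-2026-10-09"
  local values=("$required") name

  # Append extra values, skipping a duplicate of the required one.
  for name in "$@"; do
    if [[ $name != "$required" ]]; then
      values+=("$name")
    fi
  done

  # Assumption: multiple values are joined with commas in one header.
  local IFS=,
  printf 'anthropic-beta: %s\n' "${values[*]}"
}

beta_header
# anthropic-beta: ce-project-tags-2026-10-09

beta_header "ce-plugins-2026-09-01"
# anthropic-beta: ce-project-tags-2026-10-09,ce-plugins-2026-09-01
```

The output can be passed to curl directly, as in `-H "$(beta_header)"`.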

## Returns

- `data: array of BetaProjectTagKey`

  Tag keys on this page, newest first.

  - `type: "project_tag_key"`

    Object type. Always `project_tag_key`.

    default: project_tag_key

  - `id: string`

    ID of the tag key (prefixed `tkey_`).

  - `allow_any_value: boolean`

    Whether a project can be given a value for this key that is not on the key's list of values. If `true`, a project can be given any valid value except a listed value that is archived. If `false`, a project can be given only a listed value that is active.

  - `allow_on_chats_and_sessions: boolean`

    Whether the tag key is also allowed on chats and sessions. Always `false` while the key is archived.

  - `archived_at: string or null`

    RFC 3339 datetime at which the tag key was archived, or `null` while it is active.

    format: date-time

  - `created_at: string`

    RFC 3339 datetime at which the tag key was created.

    format: date-time

  - `key: string`

    The key's name, as it appears in a project's `tags`.

- `next_page: string or null`

  Opaque cursor for the next page, or `null` if there are no more results. Pass it as `page`.
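
The `allow_any_value` rule can be sketched as a small check. This endpoint does not return a key's listed values, so the two arrays below hold hypothetical sample values, and `contains` and `can_assign` are hypothetical helper names. The sketch assumes the value is otherwise valid, because this page does not define the validity rules.

```bash
# Hypothetical sample values for one tag key.
active_values=("red" "blue")
archived_values=("green")

# Hypothetical helper: succeeds if the first argument is among the rest.
contains() {
  local needle=$1 item
  shift
  for item in "$@"; do
    if [[ $item == "$needle" ]]; then
      return 0
    fi
  done
  return 1
}

# Hypothetical helper: can_assign ALLOW_ANY_VALUE VALUE
# Assumption: VALUE already satisfies the general validity rules.
can_assign() {
  local allow_any_value=$1 value=$2
  if [[ $allow_any_value == true ]]; then
    # Anything except an archived listed value.
    ! contains "$value" "${archived_values[@]}"
  else
    # Only an active listed value.
    contains "$value" "${active_values[@]}"
  fi
}

# Print the outcome for an active, an archived, and an unlisted value.
for allow in true false; do
  for value in red green purple; do
    if can_assign "$allow" "$value"; then
      echo "allow_any_value=$allow $value: allowed"
    else
      echo "allow_any_value=$allow $value: rejected"
    fi
  done
done
```

Only the unlisted value (`purple`) changes outcome between the two settings. The active value is allowed and the archived value is rejected either way.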

## Errors

In addition to the codes below, this endpoint, like any method, can return the general [HTTP errors](https://platform.claude.com/docs/en/api/errors?sdk=http).

Each code below is the value of `error.details.error_code` in the response body.

- `cmek_key_disabled` (HTTP status 400)

  The workspace's customer-managed encryption key is disabled or revoked. Re-enable the key, then retry.

- `sandbox_egress_restricted` (HTTP status 403)

  The request came from a Claude sandbox with restricted network access, and such sandboxes are not allowed to call this endpoint. Send the request from outside the sandbox, or from a sandbox with unrestricted network access.
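
A client can branch on the HTTP status together with the error code. The following is a minimal sketch: `explain_error` is a hypothetical helper, the sample body is trimmed to the documented `error.details.error_code` path, and the regular expression assumes `error_code` appears only once in the body.

```bash
# Hypothetical helper: explain_error STATUS BODY
explain_error() {
  local status=$1 body=$2 code=""

  # Assumption: error_code appears once and contains no escaped quotes.
  local pattern='"error_code"[[:space:]]*:[[:space:]]*"([^"]*)"'
  if [[ $body =~ $pattern ]]; then
    code=${BASH_REMATCH[1]}
  fi

  case "$status:$code" in
    400:cmek_key_disabled)
      echo "Re-enable the encryption key, then retry." ;;
    403:sandbox_egress_restricted)
      echo "Send the request from outside the restricted sandbox." ;;
    404:*)
      # Missing beta header, or no access to project tags.
      echo "Check the beta header and access to project tags." ;;
    *)
      echo "See the general HTTP errors (status $status)." ;;
  esac
}

# Hypothetical body, trimmed to the documented path.
explain_error 400 '{"error":{"details":{"error_code":"cmek_key_disabled"}}}'
# Re-enable the encryption key, then retry.
```

Matching on the code as well as the status matters because `400` has more than one cause here: a `page` cursor sent with a different `include_archived` value also returns `400`.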

## Example

```bash
curl https://api.anthropic.com/v1/organizations/apps/project_tag_keys \
    -H 'anthropic-version: 2026-10-21' \
    -H 'anthropic-beta: ce-project-tags-2026-10-09' \
    -H "Authorization: Bearer $ANTHROPIC_API_KEY"
```

### Response (200)

```json
{
  "data": [
    {
      "id": "id",
      "allow_any_value": true,
      "allow_on_chats_and_sessions": true,
      "archived_at": "2019-12-27T18:11:19.117Z",
      "created_at": "2019-12-27T18:11:19.117Z",
      "key": "key",
      "type": "project_tag_key"
    }
  ],
  "next_page": "next_page"
}
```
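
A non-null `next_page` means more results remain. One way to fetch them all is sketched below: it repeats the request with each cursor until `next_page` is `null`. `list_all_tag_keys` is a hypothetical helper, and extracting the cursor with a regular expression assumes the cursor contains no JSON escape sequences.

```bash
# Hypothetical helper: list_all_tag_keys [INCLUDE_ARCHIVED]
# Prints the response body of every page in order.
list_all_tag_keys() {
  local include_archived=${1:-false} page="" body
  local -a args

  # Matches a string cursor only, so a null next_page does not match.
  # Assumption: the cursor contains no JSON escape sequences.
  local pattern='"next_page"[[:space:]]*:[[:space:]]*"([^"]+)"'

  while true; do
    # include_archived stays the same on every page to avoid a 400.
    args=(
      --data-urlencode "limit=1000"
      --data-urlencode "include_archived=$include_archived"
    )
    if [[ -n $page ]]; then
      args+=(--data-urlencode "page=$page")
    fi

    # --fail makes curl exit non-zero on HTTP status 400 or above.
    body=$(curl -sS --fail -G \
      https://api.anthropic.com/v1/organizations/apps/project_tag_keys \
      "${args[@]}" \
      -H 'anthropic-version: 2026-10-21' \
      -H 'anthropic-beta: ce-project-tags-2026-10-09' \
      -H "Authorization: Bearer $ANTHROPIC_API_KEY") || return 1

    printf '%s\n' "$body"

    # Continue with the next cursor, or stop when there is none.
    if [[ $body =~ $pattern ]]; then
      page=${BASH_REMATCH[1]}
    else
      break
    fi
  done
}
```

Call `list_all_tag_keys` for active keys only, or `list_all_tag_keys true` to include archived keys. The maximum `limit` keeps the number of requests low. A JSON parser is a more robust way to read the cursor when one is available.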