---
title: List Project Tag Values
url: https://platform.claude.com/docs/en/api/beta/organization/apps/project_tag_keys/values/list
---

# List Project Tag Values

**GET** `/v1/organizations/apps/project_tag_keys/{project_tag_key_id}/values`

List the values on a tag key's list, ordered by their lower-case form.

If the key's `allow_any_value` is `true`, the request returns a `400` with error code `tag_key_not_list`, even if the key still has a list from before it was switched to allow any value.

**Accepted credentials:** an organization-level Admin API key with the `read:project_tags` scope.

Every request must include the beta header `anthropic-beta: ce-project-tags-2026-10-09`. The SDKs and the `ant` CLI send it for you. A request returns `404` if it omits this header or comes from an organization that doesn't have access to project tags. The Admin API for project tags is in beta for eligible Claude Enterprise organizations. See [Before you begin](https://platform.claude.com/docs/en/manage-claude/project-tags?sdk=http#before-you-begin).
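
As a minimal sketch, a one-item request can confirm that the key, the beta header, and organization access are all in place. The function name `check_tag_values_access` and its messages are hypothetical. It assumes `ANTHROPIC_API_KEY` holds an Admin API key with the `read:project_tags` scope.

```bash
# Hypothetical helper: request a single item and report only the HTTP status.
# Assumes ANTHROPIC_API_KEY holds an Admin API key with read:project_tags.
check_tag_values_access() {
  local key_id="$1" status
  # -o /dev/null discards the body; -w prints the status code instead.
  status=$(curl -sS -o /dev/null -w '%{http_code}' \
    "https://api.anthropic.com/v1/organizations/apps/project_tag_keys/${key_id}/values?limit=1" \
    -H 'anthropic-version: 2026-10-21' \
    -H 'anthropic-beta: ce-project-tags-2026-10-09' \
    -H "Authorization: Bearer $ANTHROPIC_API_KEY") || return 1
  case "$status" in
    200) echo "ok" ;;
    404) echo "404: check project tag access"; return 1 ;;
    *)   echo "unexpected status: $status"; return 1 ;;
  esac
}
```

For example, run `check_tag_values_access "$PROJECT_TAG_KEY_ID"` before a longer job.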

## Path parameters

- `project_tag_key_id: string`

  ID of the tag key (prefixed `tkey_`).

## Query parameters

- `include_archived: optional boolean`

  Whether to include archived values. Defaults to `false`.

  default: false

- `limit: optional number`

  Number of items to return per page.

  Defaults to `20`. Ranges from `1` to `100`.

  default: 20, minimum: 1, maximum: 100

- `page: optional string`

  Cursor from the previous response's `next_page`. Send it with the same `include_archived` and `prefix` values as the request that returned it. Otherwise, the request returns `400`.

  maxLength: 48000

- `prefix: optional string`

  Only return values that begin with this text, ignoring letter case. Must be 1 to 256 characters.

  minLength: 1, maxLength: 256
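
The query parameters can be combined as in this sketch, which fetches one page of values matching a prefix, archived values included. The function name `list_tag_values_page`, the page size of 50, and the client-side length check are illustrative choices, and `ANTHROPIC_API_KEY` is assumed to hold the Admin API key.

```bash
# Hypothetical helper: fetch one page of values that begin with a prefix.
# Assumes ANTHROPIC_API_KEY holds the Admin API key.
list_tag_values_page() {
  local key_id="$1" prefix="$2"
  # Reject prefixes outside the documented range of 1 to 256 characters.
  if [ "${#prefix}" -lt 1 ] || [ "${#prefix}" -gt 256 ]; then
    echo "prefix must be 1 to 256 characters" >&2
    return 2
  fi
  # -G sends the --data-urlencode pairs as a URL-encoded query string on a GET.
  curl -sS -G \
    "https://api.anthropic.com/v1/organizations/apps/project_tag_keys/${key_id}/values" \
    --data-urlencode "prefix=${prefix}" \
    --data-urlencode 'include_archived=true' \
    --data-urlencode 'limit=50' \
    -H 'anthropic-version: 2026-10-21' \
    -H 'anthropic-beta: ce-project-tags-2026-10-09' \
    -H "Authorization: Bearer $ANTHROPIC_API_KEY"
}
```

Using `--data-urlencode` keeps prefixes that contain spaces or `&` from breaking the query string.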

## Headers

- `"anthropic-version": optional string`

  The version of the Claude API you want to use.

  Read more about [versioning and our version history](https://platform.claude.com/docs/en/api/versioning?sdk=http).

- `"anthropic-beta": array of AnthropicBeta`

  This endpoint is in beta: requests must send `ce-project-tags-2026-10-09` in this header.

  - `string`

  - `"computer-use-2024-10-22"`

  - `"computer-use-2025-01-24"`

  - `"output-128k-2025-02-19"`

  - `"mcp-client-2025-04-04"`

  - `"mcp-client-2025-11-20"`

  - `"dev-full-thinking-2025-05-14"`

  - `"interleaved-thinking-2025-05-14"`

  - `"code-execution-2025-05-22"`

  - `"context-1m-2025-08-07"`

  - `"context-management-2025-06-27"`

  - `"model-context-window-exceeded-2025-08-26"`

  - `"fast-mode-2026-02-01"`

  - `"output-300k-2026-03-24"`

  - `"user-profiles-2026-03-24"`

  - `"user-profiles-2026-08-18"`

  - `"user-profiles-2026-09-04"`

  - `"advisor-tool-2026-03-01"`

  - `"managed-agents-2026-04-01"`

  - `"dreaming-2026-04-21"`

  - `"thinking-token-count-2026-05-13"`

  - `"server-side-fallback-2026-06-01"`

  - `"server-side-fallback-2026-07-01"`

  - `"fallback-credit-2026-06-01"`

  - `"fallback-credit-2026-07-01"`

  - `"agent-memory-2026-07-22"`

  - `"mid-conversation-tool-changes-2026-07-01"`

  - `"compact-2026-01-12"`

  - `"computer-use-2025-11-24"`

  - `"mcp-tunnels-2026-06-22"`

  - `"structured-outputs-2025-11-13"`

  - `"task-budgets-2026-03-13"`

  - `"thinking-display-updates-2026-08-18"`

  - `"mid-conversation-output-config-2026-07-01"`

  - `"thinking-binding-controls-2026-08-01"`

  - `"mid-conversation-system-clear-at-2026-08-21"`

  - `"compact-2026-09-04"`

  - `"inline-tools-2026-09-15"`

  - `"mcp-client-2026-09-15"`

  - `"ce-plugins-2026-09-01"`

  - `"spend-limit-reads-2026-09-26"`

  - `"telemetry-destinations-2026-08-11"`

  - `"webhooks-2026-10-07"`

  - `"admin-user-sign-out-2026-10-08"`

  - `"message-threads-2026-08-12"`

  - `"analytics-usage-cost-2026-08-24"`

  - `"experimental-claude-tag-2026-10-21"`

  - `"admin-ip-allowlist-2026-10-22"`

  - `"ce-claude-code-managed-settings-2026-10-06"`

  - `"ce-connectors-2026-09-16"`

  - `"ce-project-tags-2026-10-09"`

  - `"efs-2026-10-01"`

  - `"google-managed-data-controls-2026-09-01"`

  - `"mcp-client-2026-11-21"`

  - `"platform-efs-attestation-2026-11-05"`

  - `"resumption-2026-10-08"`

  - `"thinking-display-titles-2026-12-01"`

  - `"user-profiles-billing-2026-10-01"`

## Returns

- `data: array of BetaProjectTagValue`

  Listed values on this page, ordered by their lower-case form.

  - `type: "project_tag_value"`

    Object type. Always `project_tag_value`.

    default: project_tag_value

  - `archived_at: string or null`

    RFC 3339 datetime at which the value was archived, or `null` while it is active.

    format: date-time

  - `created_at: string`

    RFC 3339 datetime at which the tag key first had this value, whether it was added to the list or set on a project.

    format: date-time

  - `project_tag_key_id: string`

    ID of the tag key the value belongs to (prefixed `tkey_`).

  - `value: string`

    The value's text. Unique within its tag key and matched exactly, including letter case.

- `next_page: string or null`

  Opaque cursor for the next page, or `null` if there are no more results. Pass it as `page`.
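
One way to read the whole list is to follow `next_page` until it is `null`, repeating the same `include_archived` and `prefix` on every request. This sketch assumes `jq` is installed and `ANTHROPIC_API_KEY` holds the Admin API key; the function name `list_all_tag_values` is hypothetical.

```bash
# Hypothetical helper: print every active value, one per line, across all pages.
# Assumes jq is installed and ANTHROPIC_API_KEY holds the Admin API key.
list_all_tag_values() {
  local key_id="$1" prefix="${2:-}" page="" body
  while :; do
    # include_archived and prefix stay fixed; only the page cursor changes.
    # prefix and page are sent only when they are non-empty.
    body=$(curl -sS --fail -G \
      "https://api.anthropic.com/v1/organizations/apps/project_tag_keys/${key_id}/values" \
      --data-urlencode 'limit=100' \
      --data-urlencode 'include_archived=false' \
      ${prefix:+--data-urlencode "prefix=$prefix"} \
      ${page:+--data-urlencode "page=$page"} \
      -H 'anthropic-version: 2026-10-21' \
      -H 'anthropic-beta: ce-project-tags-2026-10-09' \
      -H "Authorization: Bearer $ANTHROPIC_API_KEY") || return 1
    printf '%s\n' "$body" | jq -r '.data[].value'
    # A null next_page becomes an empty string, which ends the loop.
    page=$(printf '%s\n' "$body" | jq -r '.next_page // empty')
    [ -n "$page" ] || break
  done
}
```

The cursor is opaque, so the loop passes it back unchanged rather than parsing it.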

## Errors

Each code below is the value of `error.details.error_code` in the response body. Any method can also return the general [HTTP errors](https://platform.claude.com/docs/en/api/errors?sdk=http).

- `cmek_key_disabled` (HTTP status 400)

  The workspace's customer-managed encryption key is disabled or revoked. Re-enable the key, then retry.

- `tag_key_not_list` (HTTP status 400)

  The tag key accepts any value, so this API does not list its values or add values to it. An owner can switch it to a list in claude.ai's settings.

- `sandbox_egress_restricted` (HTTP status 403)

  The request came from a Claude sandbox with restricted network access, and such sandboxes are not allowed to make this request. Send it from outside the sandbox, or from a sandbox with unrestricted network access.
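
A client can branch on `error.details.error_code` to suggest the matching fix. This is a minimal sketch that assumes `jq` is installed; the function name `explain_tag_values_error` and its messages are hypothetical.

```bash
# Hypothetical helper: read an error response body on stdin and print a next step.
# Assumes jq is installed.
explain_tag_values_error() {
  local code
  # A missing error_code or a non-JSON body falls through to the default case.
  code=$(jq -r '.error.details.error_code // empty' 2>/dev/null) || code=""
  case "$code" in
    cmek_key_disabled)
      echo "Re-enable the encryption key, then retry." ;;
    tag_key_not_list)
      echo "Ask an owner to switch the tag key to a list." ;;
    sandbox_egress_restricted)
      echo "Retry from outside the restricted sandbox." ;;
    *)
      echo "See the general HTTP errors." ;;
  esac
}
```

Call it only for failed requests, for example `explain_tag_values_error < response.json`, where `response.json` is a hypothetical file holding the saved error body.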

## Example

```bash
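# PROJECT_TAG_KEY_ID: a tag key ID (prefixed tkey_).
# ANTHROPIC_API_KEY: an Admin API key with the read:project_tags scope.
curl "https://api.anthropic.com/v1/organizations/apps/project_tag_keys/$PROJECT_TAG_KEY_ID/values" \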
    -H 'anthropic-version: 2026-10-21' \
    -H 'anthropic-beta: ce-project-tags-2026-10-09' \
    -H "Authorization: Bearer $ANTHROPIC_API_KEY"
```

### Response (200)

```json
{
  "data": [
    {
      "archived_at": "2019-12-27T18:11:19.117Z",
      "created_at": "2019-12-27T18:11:19.117Z",
      "project_tag_key_id": "project_tag_key_id",
      "type": "project_tag_value",
      "value": "value"
    }
  ],
  "next_page": "next_page"
}
```
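
Because `prefix` ignores letter case while `value` is matched exactly, checking for one specific value takes a second, case-sensitive comparison on the response. The sketch below assumes `jq` is installed, `ANTHROPIC_API_KEY` holds the Admin API key, the value fits the 256-character `prefix` limit, and any exact match lands on the first page given the lower-case ordering. The function name `tag_value_is_listed` is hypothetical.

```bash
# Hypothetical helper: exit 0 if the exact value is active on the list,
# 1 if it is not, and 2 if the request fails.
# Assumes jq is installed and that an exact match appears on the first page.
tag_value_is_listed() {
  local key_id="$1" value="$2" body
  # The prefix filter narrows the results but ignores letter case.
  body=$(curl -sS --fail -G \
    "https://api.anthropic.com/v1/organizations/apps/project_tag_keys/${key_id}/values" \
    --data-urlencode "prefix=${value}" \
    --data-urlencode 'limit=100' \
    -H 'anthropic-version: 2026-10-21' \
    -H 'anthropic-beta: ce-project-tags-2026-10-09' \
    -H "Authorization: Bearer $ANTHROPIC_API_KEY") || return 2
  # jq's == is case-sensitive; -e turns a false result into exit status 1.
  printf '%s\n' "$body" | jq -e --arg v "$value" 'any(.data[]; .value == $v)' >/dev/null
}
```

If the list holds `Finance`, this check succeeds for `Finance` and fails for `finance`, even though both prefixes return that value.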