---
title: List RBAC Group Claude Code Managed Settings
url: https://platform.claude.com/docs/en/api/beta/organization/claude_code/managed_settings/rbac_groups/list
---

# List RBAC Group Claude Code Managed Settings

**GET** `/v1/organizations/claude_code/managed_settings/rbac_groups`

List the RBAC Groups that have Claude Code managed settings, highest precedence first.

Each entry gives the group's status and timestamps, not its settings. The list includes deleted groups that still have settings and excludes the default settings. If the order changes while you are paging through the list, the request returns `409`; start again from the first page.

**Accepted credentials:** an organization-level Admin API key with the `read:claude_code_managed_settings` scope.

Every request must include the beta header `anthropic-beta: ce-claude-code-managed-settings-2026-10-06`. A request without it, or from an organization not enabled for this beta, returns `404`. The Claude Code Managed Settings API is in beta and is available to Claude Enterprise organizations only.
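
One way to check these requirements before running a larger script is to request a single item and look only at the status code. This is a minimal sketch: `check_access` is a hypothetical helper name, the URL and headers are the ones documented on this page, and it assumes `ANTHROPIC_API_KEY` holds an Admin API key with the required scope.

```bash
# check_access is a hypothetical helper name, not part of any SDK.
# Assumes ANTHROPIC_API_KEY holds an Admin API key with the required scope.
check_access() {
  local status
  # -o discards the response body; -w prints only the HTTP status code.
  status=$(curl -sS -o /dev/null -w '%{http_code}' \
    'https://api.anthropic.com/v1/organizations/claude_code/managed_settings/rbac_groups?limit=1' \
    -H 'anthropic-version: 2026-10-21' \
    -H 'anthropic-beta: ce-claude-code-managed-settings-2026-10-06' \
    -H "Authorization: Bearer $ANTHROPIC_API_KEY") || return 1

  case "$status" in
    200) echo 'enabled' ;;
    # Assumption: the beta header is always sent above, so a 404 is read as
    # "this organization is not enabled for the beta".
    404) echo 'not enabled' ;;
    *)   echo "unexpected status: $status" >&2; return 1 ;;
  esac
}
```

Because a missing header and a non-enabled organization both return `404`, hard-coding the header rules out the first cause.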

## Query parameters

- `limit: optional number`

  Number of items to return per page.

  Defaults to `20`. Ranges from `1` to `100`.

  minimum: 1, maximum: 100

- `page: optional string`

  Optionally set to the `next_page` token from the previous response.
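
The two parameters can be combined into a single-page request as sketched here. `fetch_page` is a hypothetical helper name; validating `limit` locally and URL-encoding the token are defensive choices of this sketch, since the token's format is not specified.

```bash
# fetch_page is a hypothetical helper name. Usage: fetch_page [limit] [page]
fetch_page() {
  local limit=${1:-20} page=${2:-}

  # Accept only integers from 1 to 100, the documented range for `limit`.
  if ! [[ $limit =~ ^([1-9][0-9]?|100)$ ]]; then
    echo "limit must be between 1 and 100, got: $limit" >&2
    return 1
  fi

  # Send `page` only when a token was given; the first page needs none.
  # Assumption: the token is opaque, so it is URL-encoded to be safe.
  local -a query=(--data-urlencode "limit=$limit")
  if [[ -n $page ]]; then
    query+=(--data-urlencode "page=$page")
  fi

  # -G sends the encoded data as the query string of a GET request.
  curl -sS -G "${query[@]}" \
    'https://api.anthropic.com/v1/organizations/claude_code/managed_settings/rbac_groups' \
    -H 'anthropic-version: 2026-10-21' \
    -H 'anthropic-beta: ce-claude-code-managed-settings-2026-10-06' \
    -H "Authorization: Bearer $ANTHROPIC_API_KEY"
}
```

For example, `fetch_page 50` requests the first page with up to 50 items, and `fetch_page 50 "$token"` requests the page identified by a previously returned `next_page` value.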

## Headers

- `"anthropic-version": optional string`

  The version of the Claude API you want to use.

  Read more about [versioning and our version history](https://platform.claude.com/docs/en/api/versioning?sdk=http).

- `"anthropic-beta": array of AnthropicBeta`

  This endpoint is in beta: requests must send `ce-claude-code-managed-settings-2026-10-06` in this header.

  - `string`

  - `"computer-use-2024-10-22"`

  - `"computer-use-2025-01-24"`

  - `"output-128k-2025-02-19"`

  - `"mcp-client-2025-04-04"`

  - `"mcp-client-2025-11-20"`

  - `"dev-full-thinking-2025-05-14"`

  - `"interleaved-thinking-2025-05-14"`

  - `"code-execution-2025-05-22"`

  - `"context-1m-2025-08-07"`

  - `"context-management-2025-06-27"`

  - `"model-context-window-exceeded-2025-08-26"`

  - `"fast-mode-2026-02-01"`

  - `"output-300k-2026-03-24"`

  - `"user-profiles-2026-03-24"`

  - `"user-profiles-2026-08-18"`

  - `"user-profiles-2026-09-04"`

  - `"advisor-tool-2026-03-01"`

  - `"managed-agents-2026-04-01"`

  - `"dreaming-2026-04-21"`

  - `"thinking-token-count-2026-05-13"`

  - `"server-side-fallback-2026-06-01"`

  - `"server-side-fallback-2026-07-01"`

  - `"fallback-credit-2026-06-01"`

  - `"fallback-credit-2026-07-01"`

  - `"agent-memory-2026-07-22"`

  - `"mid-conversation-tool-changes-2026-07-01"`

  - `"compact-2026-01-12"`

  - `"computer-use-2025-11-24"`

  - `"mcp-tunnels-2026-06-22"`

  - `"structured-outputs-2025-11-13"`

  - `"task-budgets-2026-03-13"`

  - `"thinking-display-updates-2026-08-18"`

  - `"mid-conversation-output-config-2026-07-01"`

  - `"thinking-binding-controls-2026-08-01"`

  - `"mid-conversation-system-clear-at-2026-08-21"`

  - `"compact-2026-09-04"`

  - `"inline-tools-2026-09-15"`

  - `"mcp-client-2026-09-15"`

  - `"ce-plugins-2026-09-01"`

  - `"spend-limit-reads-2026-09-26"`

  - `"telemetry-destinations-2026-08-11"`

  - `"webhooks-2026-10-07"`

  - `"admin-user-sign-out-2026-10-08"`

  - `"message-threads-2026-08-12"`

  - `"analytics-usage-cost-2026-08-24"`

  - `"experimental-claude-tag-2026-10-21"`

  - `"admin-ip-allowlist-2026-10-22"`

  - `"ce-claude-code-managed-settings-2026-10-06"`

  - `"ce-connectors-2026-09-16"`

  - `"ce-project-tags-2026-10-09"`

  - `"efs-2026-10-01"`

  - `"google-managed-data-controls-2026-09-01"`

  - `"mcp-client-2026-11-21"`

  - `"platform-efs-attestation-2026-11-05"`

  - `"resumption-2026-10-08"`

  - `"thinking-display-titles-2026-12-01"`

  - `"user-profiles-billing-2026-10-01"`

## Returns

- `data: array of BetaClaudeCodeRBACGroupManagedSettingsSummary`

  The RBAC Groups with settings on this page, highest precedence first.

  - `type: "claude_code_rbac_group_managed_settings_summary"`

    Always `claude_code_rbac_group_managed_settings_summary`.

    default: claude_code_rbac_group_managed_settings_summary

  - `created_at: string`

    When the settings document this group uses was first stored, in RFC 3339 format. This can be earlier than when the group received its settings, and it changes if the group switches to a different document.

    format: date-time

  - `rbac_group_id: string`

    The RBAC Group's ID, prefixed `rbac_group_`.

  - `rbac_group_status: BetaClaudeCodeRBACGroupStatus`

    Whether the group is still one of the organization's RBAC Groups. Its `type` is `active` if it is, `deleted` if it is not, and `unknown` if that cannot be checked right now. A deleted group's settings stay in `rbac_group_order` but match no member.

    - `BetaClaudeCodeRBACGroupStatusActive object`

      - `type: "active"`

        Always `active`.

        default: active

    - `BetaClaudeCodeRBACGroupStatusDeleted object`

      - `type: "deleted"`

        Always `deleted`.

        default: deleted

    - `BetaClaudeCodeRBACGroupStatusUnknown object`

      - `type: "unknown"`

        Always `unknown`.

        default: unknown

  - `updated_at: string`

    When this group's settings or its position in the order last changed, in RFC 3339 format. Its position changes whenever the number of groups ahead of it changes.

    format: date-time

- `next_page: string or null`

  Token to pass as `page` in the subsequent request to retrieve the next page of data.
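
A full listing follows `next_page` from request to request and starts over on `409`. The sketch below collects every `rbac_group_id` in precedence order under a few assumptions: `list_all_group_ids` is a hypothetical helper name, a `null` `next_page` is treated as the last page, the limit of three restarts is arbitrary, and fields are pulled out with `grep` and `sed` rather than a full JSON parser.

```bash
# list_all_group_ids is a hypothetical helper name.
list_all_group_ids() {
  local url='https://api.anthropic.com/v1/organizations/claude_code/managed_settings/rbac_groups'
  local max_restarts=3   # assumption: arbitrary cap on 409 restarts
  local restarts=0 page='' response status body id
  local -a ids=() query

  while true; do
    query=(--data-urlencode 'limit=100')
    if [[ -n $page ]]; then
      query+=(--data-urlencode "page=$page")
    fi

    # -w appends the status code on its own line after the body.
    response=$(curl -sS -G -w '\n%{http_code}' "${query[@]}" "$url" \
      -H 'anthropic-version: 2026-10-21' \
      -H 'anthropic-beta: ce-claude-code-managed-settings-2026-10-06' \
      -H "Authorization: Bearer $ANTHROPIC_API_KEY") || return 1
    status=${response##*$'\n'}
    body=${response%$'\n'*}

    if [[ $status == 409 ]]; then
      # The order changed: discard partial results and restart at page one.
      restarts=$((restarts + 1))
      if (( restarts > max_restarts )); then
        echo 'order kept changing; giving up' >&2
        return 1
      fi
      page=''
      ids=()
      continue
    elif [[ $status != 200 ]]; then
      echo "unexpected status: $status" >&2
      return 1
    fi

    # Append this page's IDs in the order they were returned.
    while IFS= read -r id; do
      ids+=("$id")
    done < <(grep -o '"rbac_group_id": *"[^"]*"' <<<"$body" | cut -d'"' -f4)

    # Only a quoted token matches, so `null` leaves page empty.
    # Assumption: a null next_page marks the last page.
    page=$(sed -n 's/.*"next_page": *"\([^"]*\)".*/\1/p' <<<"$body")
    if [[ -z $page ]]; then
      break
    fi
  done

  if (( ${#ids[@]} > 0 )); then
    printf '%s\n' "${ids[@]}"
  fi
}
```

The IDs are buffered and printed only after the last page, so a restart never leaves entries from an outdated order in the output.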

## Example

```bash
curl https://api.anthropic.com/v1/organizations/claude_code/managed_settings/rbac_groups \
    -H 'anthropic-version: 2026-10-21' \
    -H 'anthropic-beta: ce-claude-code-managed-settings-2026-10-06' \
    -H "Authorization: Bearer $ANTHROPIC_API_KEY"
```

### Response (200)

```json
{
  "data": [
    {
      "created_at": "2019-12-27T18:11:19.117Z",
      "rbac_group_id": "rbac_group_012rppKaSVsmTo6NqRDXQXNF",
      "rbac_group_status": {
        "type": "active"
      },
      "type": "claude_code_rbac_group_managed_settings_summary",
      "updated_at": "2019-12-27T18:11:19.117Z"
    }
  ],
  "next_page": "next_page"
}
```
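
Since the status is nested under `rbac_group_status.type`, a response of this shape can be filtered to find, for example, deleted groups whose settings no longer match any member. A minimal sketch, assuming `jq` is installed; `groups_with_status` is a hypothetical helper name.

```bash
# groups_with_status is a hypothetical helper name; assumes jq is installed.
# Reads one list response on stdin and prints the ID of each group whose
# status type equals the first argument: active, deleted, or unknown.
groups_with_status() {
  jq -r --arg status "$1" \
    '.data[] | select(.rbac_group_status.type == $status) | .rbac_group_id'
}
```

With a response saved to a hypothetical `response.json`, `groups_with_status deleted < response.json` lists the deleted groups on that page. Matching on an exact value keeps `unknown` groups separate from `deleted` ones.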