---
title: List RBAC Group Members
url: https://platform.claude.com/docs/en/api/beta/organization/rbac_groups/members/list
---

# List RBAC Group Members

**GET** `/v1/organizations/rbac_groups/{rbac_group_id}/members`

List members of an RBAC Group.

The RBAC Groups API is available to Claude Enterprise organizations only.

## Path parameters

- `rbac_group_id: string`

  ID of the RBAC Group.

## Query parameters

- `limit: optional number`

  Number of items to return per page.

  Defaults to `20`. Ranges from `1` to `1000`.

  default: 20, minimum: 1, maximum: 1000

- `page: optional string`

  Set to the `next_page` token from the previous response to fetch the next page. Omit it on the first request.
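
A minimal sketch of how the two query parameters might be passed with `curl`. The helper name `list_members_page` is hypothetical, and the client-side range check is an optional convenience rather than something the API requires. The URL and headers mirror the request example on this page.

```bash
# Hypothetical helper: fetch a single page of group members.
# Usage: list_members_page GROUP_ID [LIMIT] [PAGE_TOKEN]
list_members_page() {
  local group_id="$1" limit="${2:-20}" page="${3:-}"

  # Reject non-integers and values outside the documented 1 to 1000 range.
  if ! { [ "$limit" -ge 1 ] && [ "$limit" -le 1000 ]; } 2>/dev/null; then
    echo "limit must be an integer from 1 to 1000" >&2
    return 1
  fi

  # Collect query parameters; add `page` only when a token was supplied.
  set -- --data-urlencode "limit=$limit"
  if [ -n "$page" ]; then
    set -- "$@" --data-urlencode "page=$page"
  fi

  # -G sends the encoded parameters as a GET query string; -f fails on HTTP errors.
  curl -fsS -G "https://api.anthropic.com/v1/organizations/rbac_groups/$group_id/members" "$@" \
    -H 'anthropic-version: 2026-10-21' \
    -H "Authorization: Bearer $ANTHROPIC_API_KEY"
}
```

For example, `list_members_page "$RBAC_GROUP_ID" 100` requests the first 100 members. The sketch treats the token as opaque and URL-encodes it, so any reserved characters it might contain reach the server intact.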

## Headers

- `"anthropic-version": optional string`

  The version of the Claude API you want to use.

  See the [versioning documentation](https://platform.claude.com/docs/en/api/versioning?sdk=http) for details and version history.

## Returns

- `data: array of BetaRBACGroupMember`

  - `type: "rbac_group_member"`

    Object type.

    For RBAC Group Members, this is always `"rbac_group_member"`.

    default: rbac_group_member

  - `created_at: string`

    RFC 3339 timestamp of when the User was added to the RBAC Group.

    format: date-time

  - `email: string`

    Email of the User.

  - `rbac_group_id: string`

    ID of the RBAC Group.

  - `user_id: string`

    ID of the User.

- `has_more: boolean`

  Whether more results are available in the requested page direction.

- `next_page: string or null`

  Token to pass as `page` in the subsequent request to retrieve the next page of data.
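
One way to combine `has_more` and `next_page` is a loop that follows the token until the results run out. This is a sketch that assumes `jq` is installed; the helper name `list_all_members` is hypothetical, and stopping when either `has_more` is `false` or `next_page` is `null` is an assumption chosen to avoid an extra request.

```bash
# Hypothetical helper: print every member of a group, one JSON object per line.
# Assumes jq is available on PATH.
list_all_members() {
  local group_id="$1" page="" body

  while :; do
    # Use the maximum page size to reduce the number of requests.
    set -- --data-urlencode "limit=1000"
    if [ -n "$page" ]; then
      set -- "$@" --data-urlencode "page=$page"
    fi

    body=$(curl -fsS -G "https://api.anthropic.com/v1/organizations/rbac_groups/$group_id/members" "$@" \
      -H 'anthropic-version: 2026-10-21' \
      -H "Authorization: Bearer $ANTHROPIC_API_KEY") || return 1

    # Emit this page's members as compact JSON.
    printf '%s\n' "$body" | jq -c '.data[]'

    # Assumption: stop when has_more is false or next_page is null.
    page=$(printf '%s\n' "$body" | jq -r 'if .has_more then (.next_page // empty) else empty end')
    [ -n "$page" ] || break
  done
}
```

For example, `list_all_members "$RBAC_GROUP_ID" | jq -r '.email'` prints one email address per member. Printing each page as it arrives avoids holding the full member list in memory.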

## Example

```bash
curl "https://api.anthropic.com/v1/organizations/rbac_groups/$RBAC_GROUP_ID/members" \
    -H 'anthropic-version: 2026-10-21' \
    -H "Authorization: Bearer $ANTHROPIC_API_KEY"
```

### Response (200)

```json
{
  "data": [
    {
      "created_at": "2024-10-30T23:58:27.427722Z",
      "email": "user@example.com",
      "rbac_group_id": "rbac_group_012rppKaSVsmTo6NqRDXQXNF",
      "type": "rbac_group_member",
      "user_id": "user_01WxYzAbCdEfGhJkMnPqRsTu"
    }
  ],
  "has_more": false,
  "next_page": "eyJjdXJzb3IiOiAicmJhY19ncm91cF8wMSJ9"
}
```
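
A response of this shape can be filtered with `jq`. The sketch below assumes `jq` is installed, and both helper names (`members_tsv` and `page_has_user`) are hypothetical; each reads one response body from standard input.

```bash
# Hypothetical helper: print user_id, email, and created_at as tab-separated columns.
members_tsv() {
  jq -r '.data[] | [.user_id, .email, .created_at] | @tsv'
}

# Hypothetical helper: exit 0 if this page contains the given user_id, nonzero otherwise.
page_has_user() {
  jq -e --arg id "$1" 'any(.data[]; .user_id == $id)' >/dev/null
}
```

With the response saved to a file such as `members.json` (a placeholder name), `members_tsv < members.json` prints one row per member. Note that `page_has_user` inspects a single page only, so a negative result is conclusive only after every page has been checked.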