---
title: List RBAC Groups
url: https://platform.claude.com/docs/en/api/beta/organization/rbac_groups/list
---

# List RBAC Groups

**GET** `/v1/organizations/rbac_groups`

List RBAC Groups in the Claude Enterprise tenant.

The RBAC Groups API is available to Claude Enterprise organizations only.

## Query parameters

- `limit: optional number`

  Number of items to return per page.

  Defaults to `20`. Ranges from `1` to `1000`.

  default: 20, minimum: 1, maximum: 1000

- `page: optional string`

  Optionally set to the `next_page` token from the previous response.
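A minimal sketch of how these two parameters might be passed with `curl`. The helper name `list_rbac_groups` is hypothetical, and the client-side range check is an optional convenience based on the documented bounds. The URL and headers are taken from this page's `curl` example.

```bash
# Hypothetical helper: fetch one page of RBAC Groups.
# Usage: list_rbac_groups [limit] [page]
list_rbac_groups() {
  local limit="${1:-20}" page="${2:-}"

  # Reject non-numeric values and values outside the documented 1..1000 range.
  if ! { [ "$limit" -ge 1 ] && [ "$limit" -le 1000 ]; } 2>/dev/null; then
    echo "limit must be an integer from 1 to 1000" >&2
    return 2
  fi

  # Collect query parameters; send page only when a token was supplied.
  set -- --data-urlencode "limit=$limit"
  if [ -n "$page" ]; then
    set -- "$@" --data-urlencode "page=$page"
  fi

  # --get moves the encoded parameters into the query string of a GET request.
  curl --get --silent --show-error --fail \
    https://api.anthropic.com/v1/organizations/rbac_groups "$@" \
    -H 'anthropic-version: 2026-10-21' \
    -H "Authorization: Bearer $ANTHROPIC_API_KEY"
}
```

For example, `list_rbac_groups 100` requests the first 100 groups, and `list_rbac_groups 100 "$token"` requests the page identified by a previous `next_page` value stored in `$token`. The token is URL-encoded because the sketch treats it as opaque and makes no assumption about which characters it contains.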

## Headers

- `"anthropic-version": optional string`

  The version of the Claude API you want to use.

  Read more about [versioning and our version history](https://platform.claude.com/docs/en/api/versioning?sdk=http).

## Returns

- `data: array of BetaRBACGroup`

  - `type: "rbac_group"`

    Object type.

    For RBAC Groups, this is always `"rbac_group"`.

    default: rbac_group

  - `id: string`

    ID of the RBAC Group.

  - `created_at: string`

    RFC 3339 timestamp of when the RBAC Group was created.

    format: date-time

  - `name: string`

    Name of the RBAC Group. Uniqueness is not enforced, so multiple groups can share a name.

  - `role_ids: array of string or null`

    RBAC Role IDs attached to this RBAC Group. Role attachment is managed in the admin settings and is read-only on this API. `null` means role data was temporarily unavailable, not that the group has no roles; retry the request to tell this case apart from an empty list.

  - `source_type: "direct" or "scim"`

    How the RBAC Group was created: `"direct"` for groups created directly (for example, in the organization's admin settings), `"scim"` for groups provisioned by the identity provider.

    - `"direct"`

    - `"scim"`

  - `updated_at: string`

    RFC 3339 timestamp of when the RBAC Group was last updated.

    format: date-time

- `has_more: boolean`

  Indicates whether there are more results in the requested page direction.

- `next_page: string or null`

  Token to pass as `page` in the next request to retrieve the next page of data.
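Because `role_ids` can be `null`, empty, or populated, a client may want to keep the three cases apart. One way to do that is sketched here, assuming `jq` is installed; the helper name `summarize_roles` and the output labels are hypothetical.

```bash
# Hypothetical helper: read one response body on stdin and print one
# tab-separated line per group: id, name, role status. Assumes jq is installed.
summarize_roles() {
  jq -r '
    .data[]
    | [ .id,
        .name,
        # Check null first: it means "unavailable", not "no roles".
        ( if .role_ids == null then "unavailable"
          elif (.role_ids | length) == 0 then "none"
          else (.role_ids | join(","))
          end )
      ]
    | @tsv
  '
}
```

The order of the checks matters: `jq` reports the length of `null` as `0`, so testing the length first would label unavailable role data as an empty list. The output includes `id` because `name` alone may not identify a group.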

## Example

```bash
curl https://api.anthropic.com/v1/organizations/rbac_groups \
    -H 'anthropic-version: 2026-10-21' \
    -H "Authorization: Bearer $ANTHROPIC_API_KEY"
```

### Response (200)

```json
{
  "data": [
    {
      "id": "rbac_group_012rppKaSVsmTo6NqRDXQXNF",
      "created_at": "2024-10-30T23:58:27.427722Z",
      "name": "Engineering",
      "role_ids": [
        "rbac_role_016J8xVtKpDq3Wy9ZmN2hR4s"
      ],
      "source_type": "direct",
      "type": "rbac_group",
      "updated_at": "2024-10-30T23:58:27.427722Z"
    }
  ],
  "has_more": false,
  "next_page": "eyJjdXJzb3IiOiAicmJhY19ncm91cF8wMSJ9"
}
```
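To collect every group rather than a single page, a client can feed each `next_page` token back in as `page`. A minimal sketch, assuming `jq` is installed and that `has_more: false` marks the last page even when `next_page` is not `null` (as in the sample response); the helper name `list_all_rbac_groups` is hypothetical.

```bash
# Hypothetical helper: print every RBAC Group as one compact JSON object per line.
# Assumes jq is installed.
list_all_rbac_groups() {
  local page="" body
  while :; do
    # Use the largest documented page size; add the token after the first page.
    set -- --data-urlencode "limit=1000"
    if [ -n "$page" ]; then
      set -- "$@" --data-urlencode "page=$page"
    fi

    # --fail makes curl exit non-zero on HTTP errors, which aborts the loop.
    body=$(curl --get --silent --show-error --fail \
      https://api.anthropic.com/v1/organizations/rbac_groups "$@" \
      -H 'anthropic-version: 2026-10-21' \
      -H "Authorization: Bearer $ANTHROPIC_API_KEY") || return 1

    printf '%s\n' "$body" | jq -c '.data[]' || return 1

    # Assumption: stop when has_more is false or next_page is null.
    page=$(printf '%s\n' "$body" |
      jq -r 'if .has_more then (.next_page // "") else "" end') || return 1
    [ -n "$page" ] || break
  done
}
```

For example, `list_all_rbac_groups | jq -r 'select(.source_type == "scim") | .id'` would list the IDs of groups provisioned by the identity provider. The sketch does not retry failed requests.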