---
title: List RBAC Role Permissions
url: https://platform.claude.com/docs/en/api/beta/organization/rbac_roles/permissions/list
---

# List RBAC Role Permissions

**GET** `/v1/organizations/rbac_roles/{rbac_role_id}/permissions`

List the permissions an RBAC Role grants.

The RBAC Roles API is available to Claude Enterprise organizations only.

## Path parameters

- `rbac_role_id: string`

  ID of the RBAC Role.

## Query parameters

- `limit: optional number`

  Number of items to return per page.

  Defaults to `20`. Ranges from `1` to `1000`.

  default: 20, minimum: 1, maximum: 1000

- `page: optional string`

  Optionally set to the `next_page` token from the previous response.
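
A minimal sketch of how these query parameters might be passed with `curl`. The function `list_permissions_page` is a hypothetical helper, not part of the API. It assumes `ANTHROPIC_API_KEY` is set and reuses the URL and headers from this page's example request.

```bash
# Hypothetical helper: fetch one page of a role's permissions.
# Usage: list_permissions_page ROLE_ID [LIMIT] [PAGE]
list_permissions_page() {
  local role_id="$1" limit="${2:-20}" page="${3:-}"

  # Reject non-numeric values, then values outside the documented range.
  case "$limit" in
    *[!0-9]*) echo "limit must be an integer" >&2; return 2 ;;
  esac
  if [ "$limit" -lt 1 ] || [ "$limit" -gt 1000 ]; then
    echo "limit must be between 1 and 1000" >&2
    return 2
  fi

  # Collect the query parameters; send `page` only when a cursor was given.
  set -- --data-urlencode "limit=$limit"
  if [ -n "$page" ]; then
    set -- "$@" --data-urlencode "page=$page"
  fi

  # --get makes curl append the encoded data to the URL as a query string.
  # Assumption: ANTHROPIC_API_KEY is set in the environment.
  curl --silent --show-error --get \
    "https://api.anthropic.com/v1/organizations/rbac_roles/$role_id/permissions" \
    "$@" \
    -H 'anthropic-version: 2026-10-21' \
    -H "Authorization: Bearer $ANTHROPIC_API_KEY"
}
```

Because the `next_page` token is opaque, the sketch URL-encodes it rather than assuming it is safe to paste into a query string.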

## Headers

- `"anthropic-version": optional string`

  The version of the Claude API you want to use.

  Read more about [versioning and our version history](https://platform.claude.com/docs/en/api/versioning?sdk=http).

## Returns

- `data: array of BetaRBACRolePermission`

  - `type: "rbac_role_permission"`

    Object type.

    For RBAC Role Permissions, this is always `"rbac_role_permission"`.

    default: rbac_role_permission

  - `action: string`

    Action the permission grants on the resource.

    The set of possible actions depends on the resource type.

    An `organization` grant carries a product-feature entitlement (for example,
    `chat`), an admin-panel permission entitlement (`permission_*`), or a
    blanket capability-access mode. `capability_access_all` grants every
    product-feature entitlement except `inference_hooks_inspection`, which a
    role holds only through its own row. `capability_access_all_ga` grants the
    subset of those entitlements that belong to stable features, as that subset
    stands at permission-check time. Neither mode grants model-access
    entitlements. A consumer enumerating a role's per-feature grants should
    treat a blanket row as granting every product-feature entitlement it
    covers, or it will under-report the role's effective access.

    A `connector_tool` grant carries a tool-access action (`use` or
    `always_allow`). A `connector_scope` grant carries the scope action `grant`,
    meaning the role may receive the named OAuth scope when tokens are minted
    for the connector. `connector` and `all_connectors` grants carry a
    tool-access action, the scope action, or an authentication-method action
    (`interactive` or `managed`).

  - `resource: BetaRBACOrganizationPermissionResource or BetaRBACConnectorToolPermissionResource or BetaRBACConnectorScopePermissionResource or 2 more`

    What the permission applies to.

    A tagged union: `type` names the kind of resource and determines which
    identifier fields are present.

    - `BetaRBACOrganizationPermissionResource object`

      - `type: "organization"`

        Kind of resource the permission applies to.

        default: organization

      - `organization_id: string`

        UUID of the organization the permission applies to.

    - `BetaRBACConnectorToolPermissionResource object`

      - `type: "connector_tool"`

        Kind of resource the permission applies to.

        default: connector_tool

      - `connector_id: string`

        ID of the connector the permission applies to.

      - `tool_name: string`

        Published name of the connector tool the permission applies to.

        When the published name contains characters outside `[a-zA-Z0-9_-]` (or
        collides with a reserved form), the server encodes it into a stable
        `{prefix}_{32-hex}` form: a shortened, readable prefix of the name plus
        a hash. The published name cannot be recovered from this form.

    - `BetaRBACConnectorScopePermissionResource object`

      - `type: "connector_scope"`

        Kind of resource the permission applies to.

        default: connector_scope

      - `connector_id: string`

        ID of the connector the permission applies to.

      - `scope: string`

        OAuth scope the permission names. The role may receive this scope when
        tokens are minted for the connector.

        Subject to the same encoding rule as `tool_name`: a scope containing
        characters outside `[a-zA-Z0-9_-]` (or colliding with a reserved form)
        appears server-encoded in a stable `{prefix}_{32-hex}` form. OAuth
        scopes routinely contain `:` and `/`, so most appear encoded.

    - `BetaRBACConnectorPermissionResource object`

      - `type: "connector"`

        Kind of resource the permission applies to.

        default: connector

      - `connector_id: string`

        ID of the connector the permission applies to.

    - `BetaRBACAllConnectorsPermissionResource object`

      - `type: "all_connectors"`

        Kind of resource the permission applies to.

        default: all_connectors

- `has_more: boolean`

  Indicates whether there are more results beyond this page.

- `next_page: string or null`

  Opaque cursor for the next page. Pass as the `page` parameter on the next
  request.
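
The blanket-mode rules for `action` can be sketched as a check for whether a role holds a given entitlement. `role_has_entitlement` is a hypothetical helper. It assumes the caller knows whether a feature is currently stable (this endpoint does not say) and does not pass model-access entitlements, whose names are not listed here.

```bash
# Hypothetical helper: read the `action` values of a role's `organization`
# rows on stdin (one per line) and succeed if they grant ENTITLEMENT.
# Usage: role_has_entitlement ENTITLEMENT STABILITY
# Assumption: STABILITY is "stable" for a stable feature, anything else otherwise.
# Assumption: ENTITLEMENT is not a model-access entitlement.
role_has_entitlement() {
  local entitlement="$1" stability="$2" blanket_covers=yes action

  # Blanket modes cover product features only, minus the documented exception.
  case "$entitlement" in
    permission_*|inference_hooks_inspection) blanket_covers=no ;;
  esac

  while IFS= read -r action; do
    case "$action" in
      "$entitlement")
        return 0 ;; # granted through its own row
      capability_access_all)
        if [ "$blanket_covers" = yes ]; then return 0; fi ;;
      capability_access_all_ga)
        if [ "$blanket_covers" = yes ] && [ "$stability" = stable ]; then
          return 0
        fi ;;
    esac
  done
  return 1
}
```

With `jq` installed and a response saved to a hypothetical `page.json`, the input could come from `jq -r '.data[] | select(.resource.type == "organization") | .action' page.json`.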
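
Since `resource` is a tagged union, a consumer can branch on `type` before reading identifier fields. This sketch assumes `jq` is installed. `describe_permissions` and its output wording are hypothetical.

```bash
# Hypothetical helper: read one response page on stdin and print one line
# per permission in the form "ACTION -> TARGET". Assumes jq is installed.
describe_permissions() {
  jq -r '
    # Mark values shaped like {prefix}_{32-hex}.
    def flag_encoded:
      if test("_[0-9a-fA-F]{32}$") then . + " (likely encoded)" else . end;

    .data[]
    | .action as $action
    | .resource
    | (if .type == "organization" then "organization \(.organization_id)"
       elif .type == "connector_tool" then
         "tool \(.tool_name | flag_encoded) on connector \(.connector_id)"
       elif .type == "connector_scope" then
         "scope \(.scope | flag_encoded) on connector \(.connector_id)"
       elif .type == "connector" then "connector \(.connector_id)"
       elif .type == "all_connectors" then "all connectors"
       else "unrecognized resource type \(.type)"
       end) as $target
    | "\($action) -> \($target)"
  '
}
```

The suffix test is only a heuristic for display; it cannot recover the published name.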

## Errors

Any method can also return the general [HTTP errors](https://platform.claude.com/docs/en/api/errors?sdk=http).

Each code below is the value of `error.details.error_code` in the response body.

- `organization_type_not_supported` (HTTP status 400)

  The endpoint does not support the organization's type. Each endpoint's description says which organization types it supports.

- `parent_organization_required` (HTTP status 400)

  The endpoint serves only organizations that belong to a parent organization, and this organization belongs to none.

- `rbac_role_not_found` (HTTP status 404)

  No RBAC Role with this ID was found.
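
One way a script might react to these codes is to map each to a short hint. `explain_error_code` and its messages are hypothetical, and the fallback branch assumes that general HTTP errors may carry a different code or none.

```bash
# Hypothetical helper: turn error.details.error_code into a short hint.
explain_error_code() {
  case "$1" in
    organization_type_not_supported)
      echo "400: this API is for Claude Enterprise organizations only" ;;
    parent_organization_required)
      echo "400: the organization must belong to a parent organization" ;;
    rbac_role_not_found)
      echo "404: check the rbac_role_id path parameter" ;;
    *)
      # Assumption: general HTTP errors may have another code or no code.
      echo "see the general HTTP errors (code: ${1:-none})" ;;
  esac
}
```

With `jq` installed and the error body saved to a hypothetical `error.json`, it could be called as `explain_error_code "$(jq -r '.error.details.error_code // empty' error.json)"`.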

## Example

```bash
# Requires RBAC_ROLE_ID and ANTHROPIC_API_KEY to be set in the environment.
curl "https://api.anthropic.com/v1/organizations/rbac_roles/$RBAC_ROLE_ID/permissions" \
    -H 'anthropic-version: 2026-10-21' \
    -H "Authorization: Bearer $ANTHROPIC_API_KEY"
```

### Response (200)

```json
{
  "data": [
    {
      "action": "use",
      "resource": {
        "organization_id": "3c4f5e6d-7a8b-49c0-9d1e-2f3a4b5c6d7e",
        "type": "organization"
      },
      "type": "rbac_role_permission"
    }
  ],
  "has_more": true,
  "next_page": "eyJjdXJzb3IiOiAicmJhY19yb2xlXzAxIn0"
}
```
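
When `has_more` is `true`, as in this response, the remaining permissions are fetched by passing `next_page` back as `page`. A minimal sketch of that loop follows, assuming `jq` is installed and `ANTHROPIC_API_KEY` is set; `list_all_permissions` is a hypothetical helper name.

```bash
# Hypothetical helper: print every permission of a role as one JSON object
# per line, following the pagination cursor. Assumes curl and jq are installed.
# Usage: list_all_permissions ROLE_ID
list_all_permissions() {
  local role_id="$1" page="" body

  while :; do
    # Request the largest documented page size; add the cursor after page one.
    set -- --data-urlencode "limit=1000"
    if [ -n "$page" ]; then
      set -- "$@" --data-urlencode "page=$page"
    fi

    # --fail makes curl exit non-zero on HTTP errors, which ends the loop.
    body=$(curl --silent --show-error --fail --get \
      "https://api.anthropic.com/v1/organizations/rbac_roles/$role_id/permissions" \
      "$@" \
      -H 'anthropic-version: 2026-10-21' \
      -H "Authorization: Bearer $ANTHROPIC_API_KEY") || return 1

    printf '%s' "$body" | jq -c '.data[]'

    # Continue only while has_more is true and a cursor is present.
    page=$(printf '%s' "$body" |
      jq -r 'if .has_more then (.next_page // empty) else empty end')
    [ -n "$page" ] || break
  done
}
```

Checking both `has_more` and `next_page` keeps the loop from refetching the first page if the cursor is `null`.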