---
title: List RBAC Roles
url: https://platform.claude.com/docs/en/api/beta/organization/rbac_roles/list
---

# List RBAC Roles

**GET** `/v1/organizations/rbac_roles`

List RBAC Roles in the organization.

The RBAC Roles API is available to Claude Enterprise organizations only.

## Query parameters

- `limit: optional number`

  Number of items to return per page.

  Defaults to `20`. Ranges from `1` to `1000`.

  default: 20, minimum: 1, maximum: 1000

- `page: optional string`

  Set to the `next_page` token from the previous response to fetch the next page of results.
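
The following is a minimal sketch of one way to send these parameters with `curl`. The function name `list_rbac_roles` and the client-side range check are illustrative assumptions, not part of the API. The URL and headers match the request in the Example section.

```bash
# Hypothetical helper (not part of the API): fetch one page of RBAC Roles.
# Usage: list_rbac_roles [limit] [page]
list_rbac_roles() {
  local limit="${1:-20}"
  local page="${2:-}"

  # Client-side check (an assumption): accept only integers from 1 to 1000.
  case "$limit" in
    [1-9] | [1-9][0-9] | [1-9][0-9][0-9] | 1000) ;;
    *)
      echo "limit must be an integer from 1 to 1000" >&2
      return 2
      ;;
  esac

  # Collect the query parameters, adding `page` only when a token was given.
  set -- --data-urlencode "limit=$limit"
  if [ -n "$page" ]; then
    set -- "$@" --data-urlencode "page=$page"
  fi

  # --get appends the URL-encoded parameters to the URL as a query string.
  curl --silent --show-error --get "$@" \
    https://api.anthropic.com/v1/organizations/rbac_roles \
    -H 'anthropic-version: 2026-10-21' \
    -H "Authorization: Bearer $ANTHROPIC_API_KEY"
}
```

For example, `list_rbac_roles 100` requests up to 100 roles, and `list_rbac_roles 100 "$token"` requests the page identified by a `next_page` value saved in `$token`.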

## Headers

- `"anthropic-version": optional string`

  The version of the Claude API you want to use.

  Read more about [versioning and our version history](https://platform.claude.com/docs/en/api/versioning?sdk=http).

## Returns

- `data: array of BetaRBACRole`

  - `type: "rbac_role"`

    Object type.

    For RBAC Roles, this is always `"rbac_role"`.

    default: rbac_role

  - `id: string`

    ID of the RBAC Role.

  - `created_at: string`

    RFC 3339 datetime string indicating when the RBAC Role was created.

    format: date-time

  - `display_name: string`

    Name of the RBAC Role. For a built-in role, this is Anthropic's name for the access that the role grants. Anthropic may change this name, so store the role's `id` if you need a lasting reference to it.

  - `source: BetaRBACRoleSource`

    Whether the RBAC Role is built-in or custom. More values of `type` may be added, so do not assume that a role is `custom` just because it is not `built_in`.

    - `BetaRBACRoleSourceBuiltIn object`

      - `type: "built_in"`

        Anthropic provisions the RBAC Role, and the organization's administrators cannot change or delete it.

        default: built_in

    - `BetaRBACRoleSourceCustom object`

      - `type: "custom"`

        The organization's administrators can change and delete the RBAC Role.

        default: custom

  - `updated_at: string`

    RFC 3339 datetime string indicating when the RBAC Role was last updated.

    format: date-time

- `has_more: boolean`

  Indicates whether there are more results beyond this page.

- `next_page: string or null`

  Opaque cursor for the next page. Pass as the `page` parameter on the next request.
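
Because `source.type` may gain new values, a client can match the two documented values explicitly and handle everything else separately. The following is a minimal sketch of that pattern. The function name `role_editability`, its output labels, and the value `some_future_type` are hypothetical.

```bash
# Hypothetical helper: map a role's `source.type` to an illustrative label.
role_editability() {
  case "$1" in
    # Provisioned by Anthropic; administrators cannot change or delete it.
    built_in) echo "read-only" ;;
    # Administrators can change and delete it.
    custom) echo "editable" ;;
    # Any other value is not assumed to be `custom`.
    *) echo "unknown" ;;
  esac
}

role_editability built_in          # prints "read-only"
role_editability custom            # prints "editable"
role_editability some_future_type  # hypothetical value; prints "unknown"
```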

## Errors

Any method can also return the general [HTTP errors](https://platform.claude.com/docs/en/api/errors?sdk=http).

Each code below is the value of `error.details.error_code` in the response body.

- `organization_type_not_supported` (HTTP status 400)

  The endpoint does not support the organization's type. Each endpoint's description says which organization types it supports.

- `parent_organization_required` (HTTP status 400)

  The endpoint serves only organizations that belong to a parent organization, and this organization belongs to none.
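
Both codes share HTTP status 400, so a client has to read `error_code` to tell them apart. The following is a minimal sketch, assuming the `error_code` key appears once in the body, on the same line as its value. The function name `explain_rbac_error`, its messages, and the sample body (which contains only the documented `error.details.error_code` path) are illustrative.

```bash
# Hypothetical helper: read an error response body on stdin and explain it.
explain_rbac_error() {
  local code
  # Assumption: `error_code` appears once, on the same line as its value.
  code="$(sed -n 's/.*"error_code" *: *"\([^"]*\)".*/\1/p')"

  case "$code" in
    organization_type_not_supported)
      echo "Unsupported organization type: Claude Enterprise is required."
      ;;
    parent_organization_required)
      echo "This organization does not belong to a parent organization."
      ;;
    *)
      # No code or an unrecognized code: fall back to general error handling.
      echo "Other error: see the general HTTP errors."
      ;;
  esac
}

# Illustrative body, trimmed to the documented path (not a real response).
echo '{"error":{"details":{"error_code":"parent_organization_required"}}}' |
  explain_rbac_error
```

A dedicated JSON parser such as `jq` is more robust than `sed` when one is available.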

## Example

```bash
curl https://api.anthropic.com/v1/organizations/rbac_roles \
    -H 'anthropic-version: 2026-10-21' \
    -H "Authorization: Bearer $ANTHROPIC_API_KEY"
```

### Response (200)

```json
{
  "data": [
    {
      "id": "rbac_role_016J8xVtKpDq3Wy9ZmN2hR4s",
      "created_at": "2024-10-30T23:58:27.427722Z",
      "display_name": "Project Editor",
      "source": {
        "type": "built_in"
      },
      "type": "rbac_role",
      "updated_at": "2024-10-30T23:58:27.427722Z"
    }
  ],
  "has_more": true,
  "next_page": "eyJjdXJzb3IiOiAicmJhY19yb2xlXzAxIn0"
}
```
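
This response has `has_more` set to `true`, so further roles can be fetched by passing `next_page` back as `page`. The following is a minimal sketch of that loop, assuming each key and its value appear on the same line of the response. The function name `list_all_rbac_roles` is hypothetical.

```bash
# Hypothetical helper: print the response body of every page of RBAC Roles.
list_all_rbac_roles() {
  local page=""
  local body

  while :; do
    # Request the maximum page size; add `page` after the first request.
    set -- --data-urlencode "limit=1000"
    if [ -n "$page" ]; then
      set -- "$@" --data-urlencode "page=$page"
    fi

    # --fail makes curl exit non-zero on HTTP errors, which ends the loop.
    body="$(curl --silent --show-error --fail --get "$@" \
      https://api.anthropic.com/v1/organizations/rbac_roles \
      -H 'anthropic-version: 2026-10-21' \
      -H "Authorization: Bearer $ANTHROPIC_API_KEY")" || return 1
    printf '%s\n' "$body"

    # Stop unless the response reports more results.
    case "$body" in
      *'"has_more": true'* | *'"has_more":true'*) ;;
      *) break ;;
    esac

    # Assumption: `next_page` and its value are on the same line.
    # A null cursor does not match the pattern and leaves `page` empty.
    page="$(printf '%s\n' "$body" |
      sed -n 's/.*"next_page" *: *"\([^"]*\)".*/\1/p')"
    [ -n "$page" ] || break
  done
}
```

The cursor is opaque, so the loop passes it back unchanged. If `jq` is installed, `list_all_rbac_roles | jq -r '.data[] | [.id, .display_name] | @tsv'` lists each role's `id` next to its current name.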