---
title: List Review Notices
url: https://platform.claude.com/docs/en/api/beta/compliance/review/notices/list
---

# List Review Notices

**GET** `/v1/compliance/review/notices`

List the notices that Anthropic has sent to the organizations the API key can reach, newest first by default. A notice is returned only if the API key can read every case in its `case_ids`.

To poll, store the largest `created_at` you have read and send it as `created_at[gte]` on the next request. Read every page and deduplicate results by `id`, because this filter can return notices you have already read. Store the new largest value only after the last page.
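
A minimal sketch of this polling loop, assuming `curl` and `jq` are installed. The `poll_notices` function and the `since` and `seen_ids` state files are hypothetical names. The sketch also assumes that every `created_at` is a UTC timestamp in the same format, so that string order matches time order.

```bash
#!/usr/bin/env bash
# Hypothetical helper: print each unseen notice as one JSON line.
# Usage: poll_notices STATE_DIR
poll_notices() {
  local state_dir=$1
  # Hypothetical state files: the largest created_at read, and the IDs already printed.
  local since_file=$state_dir/since seen_file=$state_dir/seen_ids
  local LC_ALL=C since="" page="" newest body notice id created
  local -a args

  mkdir -p "$state_dir"
  touch "$seen_file"
  if [ -f "$since_file" ]; then since=$(cat "$since_file"); fi
  newest=$since

  while :; do
    args=(-fsS -G https://api.anthropic.com/v1/compliance/review/notices
      -H 'anthropic-version: 2026-10-21'
      -H "Authorization: Bearer $ANTHROPIC_API_KEY")
    # %5B and %5D are the percent-encoded brackets in created_at[gte].
    if [ -n "$since" ]; then args+=(--data-urlencode "created_at%5Bgte%5D=$since"); fi
    if [ -n "$page" ]; then args+=(--data-urlencode "page=$page"); fi
    body=$(curl "${args[@]}") || return 1

    while IFS= read -r notice; do
      id=$(jq -r '.id' <<<"$notice")
      created=$(jq -r '.created_at' <<<"$notice")
      # Assumption: same-format UTC timestamps compare correctly as strings.
      if [[ $created > $newest ]]; then newest=$created; fi
      # Print only the notices that no earlier poll has printed.
      if ! grep -qxF -- "$id" "$seen_file"; then
        printf '%s\n' "$notice"
        printf '%s\n' "$id" >>"$seen_file"
      fi
    done < <(jq -c '.data[]' <<<"$body")

    page=$(jq -r '.next_page // empty' <<<"$body")
    if [ -z "$page" ]; then break; fi
  done

  # Advance the stored value only after the last page has been read.
  printf '%s\n' "$newest" >"$since_file"
}
```

If a request fails partway through, the function returns before it writes `since`, so the next run starts from the same time and the ID list filters out what was already printed.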

An Admin API key with the `read:compliance_review_cases` scope can call this endpoint.

## Query parameters

- `case_id: optional string`

  Return only notices whose `case_ids` include this case (`rvc_...`). If the API key can't read the case, the response contains an empty list.

- `"created_at[gt]": optional string`

  Return only notices whose `created_at` is after this time.

  format: date-time

- `"created_at[gte]": optional string`

  Return notices whose `created_at` is at or after this time. Notices slightly older than this time are also returned, so that a poll misses no notice.

  format: date-time

- `"created_at[lt]": optional string`

  Return only notices whose `created_at` is before this time.

  format: date-time

- `"created_at[lte]": optional string`

  Return only notices whose `created_at` is at or before this time.

  format: date-time

- `limit: optional number`

  Number of notices to return per page, between 1 and 100. Defaults to 20.

  format: int32

- `order: optional BetaComplianceReviewOrder`

  Sort direction, by `created_at` and then by `id`. Defaults to `desc`.

  - `"asc"`

    Oldest first.

  - `"desc"`

    Newest first.

- `page: optional string`

  Opaque cursor from a previous response's `next_page`. Leave it out to get the first page. A cursor works only with the filters and sort order of the request that returned it.
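
These parameters can be combined as in the following sketch, which reads every page of one case's notices in a time window, oldest first. It assumes `curl` and `jq` are installed; `list_case_notices` and its arguments are hypothetical names.

```bash
#!/usr/bin/env bash
# Hypothetical helper: print one case's notices in (AFTER, UP_TO] as JSON lines.
# Usage: list_case_notices CASE_ID AFTER UP_TO
list_case_notices() {
  local case_id=$1 after=$2 up_to=$3 page="" body
  local -a args
  # curl encodes only the value, so the brackets in the names are pre-encoded.
  local -a filters=(
    --data-urlencode "case_id=$case_id"
    --data-urlencode "created_at%5Bgt%5D=$after"
    --data-urlencode "created_at%5Blte%5D=$up_to"
    --data-urlencode "order=asc"
    --data-urlencode "limit=100"
  )

  while :; do
    # Resend the same filters and order with every cursor.
    args=("${filters[@]}")
    if [ -n "$page" ]; then args+=(--data-urlencode "page=$page"); fi
    body=$(curl -fsS -G https://api.anthropic.com/v1/compliance/review/notices \
      -H 'anthropic-version: 2026-10-21' \
      -H "Authorization: Bearer $ANTHROPIC_API_KEY" \
      "${args[@]}") || return 1

    jq -c '.data[]' <<<"$body"

    # next_page is null on the last page.
    page=$(jq -r '.next_page // empty' <<<"$body")
    if [ -z "$page" ]; then break; fi
  done
}
```

The lower bound uses `created_at[gt]` rather than `created_at[gte]`, because `created_at[gte]` also returns notices slightly older than the given time.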

## Headers

- `"anthropic-version": optional string`

  The version of the Claude API you want to use.

  Read more about [versioning and our version history](https://platform.claude.com/docs/en/api/versioning?sdk=http).

- `"anthropic-beta": optional array of AnthropicBeta`

  Optional header that specifies one or more beta versions to use.

  - `string`

  - `"computer-use-2024-10-22"`

  - `"computer-use-2025-01-24"`

  - `"output-128k-2025-02-19"`

  - `"mcp-client-2025-04-04"`

  - `"mcp-client-2025-11-20"`

  - `"dev-full-thinking-2025-05-14"`

  - `"interleaved-thinking-2025-05-14"`

  - `"code-execution-2025-05-22"`

  - `"context-1m-2025-08-07"`

  - `"context-management-2025-06-27"`

  - `"model-context-window-exceeded-2025-08-26"`

  - `"fast-mode-2026-02-01"`

  - `"output-300k-2026-03-24"`

  - `"user-profiles-2026-03-24"`

  - `"user-profiles-2026-08-18"`

  - `"user-profiles-2026-09-04"`

  - `"advisor-tool-2026-03-01"`

  - `"managed-agents-2026-04-01"`

  - `"dreaming-2026-04-21"`

  - `"thinking-token-count-2026-05-13"`

  - `"server-side-fallback-2026-06-01"`

  - `"server-side-fallback-2026-07-01"`

  - `"fallback-credit-2026-06-01"`

  - `"fallback-credit-2026-07-01"`

  - `"agent-memory-2026-07-22"`

  - `"mid-conversation-tool-changes-2026-07-01"`

  - `"compact-2026-01-12"`

  - `"computer-use-2025-11-24"`

  - `"mcp-tunnels-2026-06-22"`

  - `"structured-outputs-2025-11-13"`

  - `"task-budgets-2026-03-13"`

  - `"thinking-display-updates-2026-08-18"`

  - `"mid-conversation-output-config-2026-07-01"`

  - `"thinking-binding-controls-2026-08-01"`

  - `"mid-conversation-system-clear-at-2026-08-21"`

  - `"compact-2026-09-04"`

  - `"inline-tools-2026-09-15"`

  - `"mcp-client-2026-09-15"`

  - `"ce-plugins-2026-09-01"`

  - `"spend-limit-reads-2026-09-26"`

  - `"telemetry-destinations-2026-08-11"`

  - `"webhooks-2026-10-07"`

  - `"admin-user-sign-out-2026-10-08"`

  - `"message-threads-2026-08-12"`

  - `"analytics-usage-cost-2026-08-24"`

  - `"experimental-claude-tag-2026-10-21"`

  - `"admin-ip-allowlist-2026-10-22"`

  - `"ce-claude-code-managed-settings-2026-10-06"`

  - `"ce-connectors-2026-09-16"`

  - `"ce-project-tags-2026-10-09"`

  - `"efs-2026-10-01"`

  - `"google-managed-data-controls-2026-09-01"`

  - `"mcp-client-2026-11-21"`

  - `"platform-efs-attestation-2026-11-05"`

  - `"resumption-2026-10-08"`

  - `"thinking-display-titles-2026-12-01"`

  - `"user-profiles-billing-2026-10-01"`
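
A minimal sketch of sending several beta values in one request, assuming the array is written as a comma-separated header value. The `beta_header` and `list_notices_with_betas` functions are hypothetical names, and the caller chooses which values to pass.

```bash
#!/usr/bin/env bash
# Hypothetical helper: build the header line from one or more beta names.
# Assumption: multiple values are joined with commas.
beta_header() {
  local IFS=,
  printf 'anthropic-beta: %s\n' "$*"
}

# Hypothetical helper: list notices with the given beta names enabled.
list_notices_with_betas() {
  curl -fsS https://api.anthropic.com/v1/compliance/review/notices \
    -H 'anthropic-version: 2026-10-21' \
    -H "$(beta_header "$@")" \
    -H "Authorization: Bearer $ANTHROPIC_API_KEY"
}
```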

## Returns

- `data: array of BetaComplianceReviewNotice`

  The notices on this page.

  - `type: "compliance_review_notice"`

    The object type, always `compliance_review_notice`.

  - `id: string`

    The unique ID of the notice (`rvn_...`).

  - `case_ids: array of string`

    The IDs of the cases that the notice is about (`rvc_...`). Empty when the notice is about the whole organization.

  - `created_at: string`

    When Anthropic sent the notice.

    format: date-time

  - `kind: BetaComplianceReviewNoticeKind`

    What kind of notice this is.

    - `BetaComplianceReviewNoticeKindResponseRequested object`

      Anthropic asks you to respond to the cases in the notice's `case_ids`.

      - `type: "response_requested"`

    - `BetaComplianceReviewNoticeKindWarning object`

      Anthropic warns the organization. If the notice needs an answer, its `message` explains how to reply.

      - `type: "warning"`

    - `BetaComplianceReviewNoticeKindQuestion object`

      Anthropic asks the organization a question. The notice's `message` explains how to reply.

      - `type: "question"`

    - `BetaComplianceReviewNoticeKindActionTaken object`

      Anthropic took an action, such as a suspension. If the notice needs an answer, its `message` explains how to reply.

      - `type: "action_taken"`

      - `action: BetaComplianceReviewNoticeAction`

        The action that Anthropic took.

        - `BetaComplianceReviewWarningLetterAction object`

          Anthropic emailed the organization a warning.

          - `type: "warning_letter"`

        - `BetaComplianceReviewOrganizationBannedAction object`

          Anthropic suspended the whole organization.

          - `type: "organization_banned"`

        - `BetaComplianceReviewOtherAction object`

          Only the notice's `message` names the action.

          - `type: "other"`

  - `message: string`

    The text of the notice.

  - `organization_id: string`

    The UUID of the organization that the notice is for.

  - `respond_by: string or null`

    The time by which Anthropic asks for an answer. Null when there is no deadline. Missing this deadline does not change any case, and the time to respond to a case can end before this deadline.

    format: date-time

- `next_page: string or null`

  Cursor for the next page. Null on the last page.
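
The `type` field of `kind` tells the four variants apart, and only `action_taken` carries an `action`. A minimal sketch of reading these fields, assuming `jq` is installed; `summarize_notices` and the `organization-wide` label are hypothetical.

```bash
#!/usr/bin/env bash
# Hypothetical helper: read one response page on stdin and print
# "id<TAB>kind<TAB>scope" for each notice.
summarize_notices() {
  jq -r '
    .data[]
    # Only action_taken has a nested action object.
    | (if .kind.type == "action_taken"
       then "action_taken/\(.kind.action.type)"
       else .kind.type end) as $kind
    # Empty case_ids means the notice is about the whole organization.
    # The "organization-wide" label is hypothetical.
    | (if (.case_ids | length) == 0
       then "organization-wide"
       else (.case_ids | join(",")) end) as $scope
    | [.id, $kind, $scope]
    | @tsv
  '
}
```

When the action type is `other`, the summary does not identify the action; read the notice's `message` for it.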

## Example

```bash
curl https://api.anthropic.com/v1/compliance/review/notices \
    -H 'anthropic-version: 2026-10-21' \
    -H "Authorization: Bearer $ANTHROPIC_API_KEY"
```

### Response (200)

```json
{
  "data": [
    {
      "id": "id",
      "case_ids": [
        "string"
      ],
      "created_at": "2019-12-27T18:11:19.117Z",
      "kind": {
        "type": "response_requested"
      },
      "message": "message",
      "organization_id": "organization_id",
      "respond_by": "2019-12-27T18:11:19.117Z",
      "type": "compliance_review_notice"
    }
  ],
  "next_page": "next_page"
}
```
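
A response in this shape can be reduced to the notices that have a deadline, earliest first. This is a sketch, assuming `jq` is installed and that every `respond_by` is a UTC timestamp in the same format; `notice_deadlines` is a hypothetical name.

```bash
#!/usr/bin/env bash
# Hypothetical helper: read one response page on stdin and print
# "respond_by<TAB>id" for each notice that has a deadline.
notice_deadlines() {
  jq -r '
    # A null respond_by means there is no deadline.
    [.data[] | select(.respond_by != null)]
    # Assumption: same-format UTC timestamps sort correctly as strings.
    | sort_by(.respond_by)
    | .[]
    | [.respond_by, .id]
    | @tsv
  '
}
```

The output covers a single page and only the notices' own deadlines, not the time left to respond to each case.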

## Example (Claude Platform on AWS)

```bash
curl "https://aws-external-anthropic.$AWS_REGION.api.aws/v1/compliance/review/notices" \
    -H 'anthropic-version: 2026-10-21' \
    --aws-sigv4 "aws:amz:$AWS_REGION:aws-external-anthropic" \
    --user "$AWS_ACCESS_KEY_ID:$AWS_SECRET_ACCESS_KEY" \
    -H "x-amz-security-token: $AWS_SESSION_TOKEN" \
    -H "anthropic-workspace-id: $ANTHROPIC_AWS_WORKSPACE_ID"
```

## Example (Google Cloud, Anthropic managed)

```bash
curl "https://claude.googleapis.com/v1/projects/$ANTHROPIC_GOOGLE_CLOUD_PROJECT/locations/global/claudeOrganization/invoke/v1/compliance/review/notices" \
    -H 'anthropic-version: 2026-10-21' \
    -H "Authorization: Bearer $(gcloud auth application-default print-access-token)"
```