---
title: List Service Account Workspace Members
url: https://platform.claude.com/docs/en/api/beta/organization/workspaces/service_accounts/list
---

# List Service Account Workspace Members

**GET** `/v1/organizations/workspaces/{workspace_id}/service_accounts`

**Requires an OAuth access token with the `org:admin` scope**, obtained from `ant auth login --scope org:admin` or through a workload identity federation (WIF) rule. Admin API keys are not accepted. See [Manage WIF with the Admin API](https://platform.claude.com/docs/en/manage-claude/wif-admin-api?sdk=http).

List the service accounts that are members of a workspace.

Each entry includes the service account's `workspace_role`. To paginate,
set `limit` and pass the `next_page` cursor back as `page`. Requests for
an archived workspace return 400; use
`GET /service_accounts/{id}/workspaces` to audit memberships of an
archived workspace. The results omit the implicit default-workspace
membership and memberships of archived service accounts.
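
Because an archived workspace returns 400 rather than an empty list, a script may want to handle that status separately. The following is a minimal sketch. The function name `list_members`, the variable `ANTHROPIC_OAUTH_TOKEN`, and the return codes are assumptions for illustration.

```bash
# Hypothetical helper: print the response body on 200, report errors otherwise.
# Assumption: ANTHROPIC_OAUTH_TOKEN holds an OAuth token with the org:admin scope.
list_members() {
  local workspace_id="$1" response http_code body
  # -w appends the HTTP status code on its own final line.
  response=$(curl -sS -w '\n%{http_code}' \
    "https://api.anthropic.com/v1/organizations/workspaces/${workspace_id}/service_accounts" \
    -H "Authorization: Bearer $ANTHROPIC_OAUTH_TOKEN") || return 1
  http_code=$(printf '%s\n' "$response" | tail -n 1)
  body=$(printf '%s\n' "$response" | sed '$d')
  case "$http_code" in
    200) printf '%s\n' "$body" ;;
    400) echo "400: workspace may be archived: $body" >&2; return 2 ;;
    *)   echo "unexpected status $http_code: $body" >&2; return 1 ;;
  esac
}
```

A 400 can have causes other than an archived workspace, so the sketch prints the error body instead of assuming the reason.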

## Path parameters

- `workspace_id: string`

  ID of the workspace.

## Query parameters

- `limit: optional number`

  Number of results per page.

  default: 20, minimum: 1, maximum: 100

- `page: optional string`

  Opaque cursor from a previous response's `next_page`.
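
One way to combine `limit` and `page` is to loop until `next_page` comes back `null`. This is a sketch under stated assumptions: `list_all_pages` and `ANTHROPIC_OAUTH_TOKEN` are hypothetical names, and the `sed` extraction assumes the cursor contains no quote characters.

```bash
# Hypothetical helper: print every page of results, one response after another.
# Assumption: ANTHROPIC_OAUTH_TOKEN holds an OAuth token with the org:admin scope.
list_all_pages() {
  local workspace_id="$1" cursor="" response
  while :; do
    # Rebuild the query arguments; omit page on the first request.
    set -- --data-urlencode "limit=100"
    if [ -n "$cursor" ]; then
      set -- "$@" --data-urlencode "page=$cursor"
    fi
    # -G sends the data as a query string; -f fails on HTTP error statuses.
    response=$(curl -fsS -G \
      "https://api.anthropic.com/v1/organizations/workspaces/${workspace_id}/service_accounts" \
      -H "Authorization: Bearer $ANTHROPIC_OAUTH_TOKEN" "$@") || return 1
    printf '%s\n' "$response"
    # A null next_page does not match the quoted pattern, so cursor becomes empty.
    # Assumption: the cursor contains no quote characters.
    cursor=$(printf '%s\n' "$response" | sed -n 's/.*"next_page": *"\([^"]*\)".*/\1/p')
    [ -n "$cursor" ] || break
  done
}
```

The cursor is opaque, so the sketch URL-encodes it and passes it back unchanged. Where `jq` is available, `jq -r '.next_page // empty'` is a sturdier way to read it.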

## Headers

- `"anthropic-version": optional string`

  The version of the Claude API you want to use.

  Read more about [versioning and the version history](https://platform.claude.com/docs/en/api/versioning?sdk=http).

- `"anthropic-beta": optional array of AnthropicBeta`

  Optional header to specify the beta version(s) you want to use.

  - `string`

  - `"computer-use-2024-10-22"`

  - `"computer-use-2025-01-24"`

  - `"output-128k-2025-02-19"`

  - `"mcp-client-2025-04-04"`

  - `"mcp-client-2025-11-20"`

  - `"dev-full-thinking-2025-05-14"`

  - `"interleaved-thinking-2025-05-14"`

  - `"code-execution-2025-05-22"`

  - `"context-1m-2025-08-07"`

  - `"context-management-2025-06-27"`

  - `"model-context-window-exceeded-2025-08-26"`

  - `"fast-mode-2026-02-01"`

  - `"output-300k-2026-03-24"`

  - `"user-profiles-2026-03-24"`

  - `"user-profiles-2026-08-18"`

  - `"user-profiles-2026-09-04"`

  - `"advisor-tool-2026-03-01"`

  - `"managed-agents-2026-04-01"`

  - `"dreaming-2026-04-21"`

  - `"thinking-token-count-2026-05-13"`

  - `"server-side-fallback-2026-06-01"`

  - `"server-side-fallback-2026-07-01"`

  - `"fallback-credit-2026-06-01"`

  - `"fallback-credit-2026-07-01"`

  - `"agent-memory-2026-07-22"`

  - `"mid-conversation-tool-changes-2026-07-01"`

  - `"compact-2026-01-12"`

  - `"computer-use-2025-11-24"`

  - `"mcp-tunnels-2026-06-22"`

  - `"structured-outputs-2025-11-13"`

  - `"task-budgets-2026-03-13"`

  - `"thinking-display-updates-2026-08-18"`

  - `"mid-conversation-output-config-2026-07-01"`

  - `"thinking-binding-controls-2026-08-01"`

  - `"mid-conversation-system-clear-at-2026-08-21"`

  - `"compact-2026-09-04"`

  - `"inline-tools-2026-09-15"`

  - `"mcp-client-2026-09-15"`

  - `"ce-plugins-2026-09-01"`

  - `"spend-limit-reads-2026-09-26"`

  - `"telemetry-destinations-2026-08-11"`

  - `"webhooks-2026-10-07"`

  - `"admin-user-sign-out-2026-10-08"`

  - `"message-threads-2026-08-12"`

  - `"analytics-usage-cost-2026-08-24"`

  - `"experimental-claude-tag-2026-10-21"`

  - `"admin-ip-allowlist-2026-10-22"`

  - `"ce-claude-code-managed-settings-2026-10-06"`

  - `"ce-connectors-2026-09-16"`

  - `"ce-project-tags-2026-10-09"`

  - `"efs-2026-10-01"`

  - `"google-managed-data-controls-2026-09-01"`

  - `"mcp-client-2026-11-21"`

  - `"platform-efs-attestation-2026-11-05"`

  - `"resumption-2026-10-08"`

  - `"thinking-display-titles-2026-12-01"`

  - `"user-profiles-billing-2026-10-01"`
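
Since `anthropic-beta` accepts an array, a request may need to carry several values. A minimal sketch, assuming multiple values are sent as one comma-separated header; `join_betas`, `list_members_with_betas`, and `ANTHROPIC_OAUTH_TOKEN` are hypothetical names.

```bash
# Hypothetical helper: join all arguments with commas.
# Assumption: multiple betas are sent as one comma-separated header value.
join_betas() {
  (IFS=,; printf '%s' "$*")
}

# Hypothetical helper: first argument is the workspace ID, the rest are beta names.
# Assumption: ANTHROPIC_OAUTH_TOKEN holds an OAuth token with the org:admin scope.
list_members_with_betas() {
  local workspace_id="$1"
  shift
  curl -fsS \
    "https://api.anthropic.com/v1/organizations/workspaces/${workspace_id}/service_accounts" \
    -H 'anthropic-version: 2026-10-21' \
    -H "anthropic-beta: $(join_betas "$@")" \
    -H "Authorization: Bearer $ANTHROPIC_OAUTH_TOKEN"
}
```

The header is optional, so send it only when you need a specific beta.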

## Returns

- `data: array of BetaServiceAccountWorkspaceMember`

  - `type: "service_account_workspace_member"`

    default: service_account_workspace_member

  - `created_by_actor_id: string or null`

    Tagged ID (`user_...`/`svac_...`) of the actor who created this membership.

  - `implicit: boolean or null`

    True when this is the implicit default-workspace membership that every service account has when no explicit membership exists. Implicit memberships have the role `workspace_user` and cannot be removed. This endpoint does not return implicit memberships.

  - `service_account_id: string`

    Tagged service account ID (`svac_...`).

  - `workspace_id: string`

    Tagged workspace ID (`wrkspc_...`).

  - `workspace_role: BetaWorkspaceRole`

    Role of the service account in this workspace. Service accounts cannot hold the `workspace_billing` role.

    - `"workspace_admin"`

    - `"workspace_billing"`

    - `"workspace_developer"`

    - `"workspace_restricted_developer"`

    - `"workspace_user"`

- `next_page: string or null`

  Opaque cursor for the next page, or `null` if there are no more results.
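
To show how these fields might be consumed, here is a rough sketch that prints the service accounts holding a given role. The function `members_with_role` and the sample IDs are hypothetical, and the text-based parsing assumes each member is a flat object whose values contain no spaces, braces, or quotes.

```bash
# Hypothetical helper: read a response on stdin, print IDs whose role matches $1.
# Assumption: member objects are flat and values contain no spaces, braces, or quotes.
members_with_role() {
  # Strip whitespace, put each member on its own line, keep matching roles, extract IDs.
  tr -d ' \t\r\n' | tr '}' '\n' \
    | sed -n "/\"workspace_role\":\"$1\"/p" \
    | sed -n 's/.*"service_account_id":"\([^"]*\)".*/\1/p'
}

# Hypothetical sample response, trimmed to the fields used here.
sample='{"data": [
  {"service_account_id": "svac_a", "workspace_role": "workspace_admin"},
  {"service_account_id": "svac_b", "workspace_role": "workspace_user"}
], "next_page": null}'

printf '%s' "$sample" | members_with_role workspace_admin  # prints svac_a
```

With `jq` installed, `jq -r '.data[] | select(.workspace_role == "workspace_admin") | .service_account_id'` does the same with a real JSON parser.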

## Example

```bash
curl https://api.anthropic.com/v1/organizations/workspaces/$WORKSPACE_ID/service_accounts \
    -H 'anthropic-version: 2026-10-21' \
    -H "Authorization: Bearer $ANTHROPIC_API_KEY"
```

### Response (200)

```json
{
  "data": [
    {
      "created_by_actor_id": "created_by_actor_id",
      "implicit": true,
      "service_account_id": "service_account_id",
      "type": "service_account_workspace_member",
      "workspace_id": "workspace_id",
      "workspace_role": "workspace_admin"
    }
  ],
  "next_page": "next_page"
}
```