---
title: List Service Accounts
url: https://platform.claude.com/docs/en/api/beta/organization/service_accounts/list
---

# List Service Accounts

**GET** `/v1/organizations/service_accounts`

**Requires an OAuth access token with the `org:admin` scope**, obtained from `ant auth login --scope org:admin` or through a workload identity federation (WIF) rule. Admin API keys are not accepted. See [Manage WIF with the Admin API](https://platform.claude.com/docs/en/manage-claude/wif-admin-api?sdk=http).

List service accounts in the caller's organization.

Results are ordered by creation time, newest first. To paginate, set the page
size with `limit` and pass each response's `next_page` cursor as the `page`
parameter of the next request. Set `include_archived=true` to include archived
service accounts.
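
A minimal sketch of the pagination loop, assuming `curl` and `jq` are installed. The function name `list_all_service_accounts` is hypothetical, and `ANTHROPIC_OAUTH_TOKEN` is a placeholder variable name for the `org:admin` OAuth access token.

```bash
# Hypothetical helper: prints every non-archived service account, one JSON object per line.
# Assumption: ANTHROPIC_OAUTH_TOKEN (placeholder name) holds an org:admin OAuth token.
list_all_service_accounts() {
  local page="" body
  while :; do
    # -G sends the --data-urlencode values as query parameters of a GET request.
    # The page parameter is added only when a cursor is available.
    body=$(curl -fsS -G https://api.anthropic.com/v1/organizations/service_accounts \
      -H 'anthropic-version: 2026-10-21' \
      -H "Authorization: Bearer $ANTHROPIC_OAUTH_TOKEN" \
      --data-urlencode "limit=100" \
      ${page:+--data-urlencode "page=$page"}) || return 1

    printf '%s\n' "$body" | jq -c '.data[]'

    # A null next_page yields an empty string, which ends the loop.
    page=$(printf '%s\n' "$body" | jq -r '.next_page // empty')
    [ -n "$page" ] || break
  done
}
```

For example, `list_all_service_accounts | jq -r .name` prints the account names, newest first. Using the maximum `limit` of 100 keeps the number of requests low.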

## Query parameters

- `include_archived: optional boolean`

  Whether to include archived service accounts in the results.

  default: false

- `limit: optional number`

  Number of results per page.

  default: 20, minimum: 1, maximum: 100

- `page: optional string`

  Opaque cursor from a previous response's `next_page`. Omit it to fetch the first page.
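
These parameters can be combined in a single request as sketched here, assuming `curl` is installed. The function `fetch_service_accounts_page` is hypothetical, `ANTHROPIC_OAUTH_TOKEN` is a placeholder variable name, and the range check on `limit` is a client-side convenience that mirrors the documented bounds.

```bash
# Hypothetical helper. Usage: fetch_service_accounts_page [limit] [include_archived] [page]
# Assumption: ANTHROPIC_OAUTH_TOKEN (placeholder name) holds an org:admin OAuth token.
fetch_service_accounts_page() {
  # Fall back to the documented defaults: limit=20, include_archived=false.
  local limit="${1:-20}" include_archived="${2:-false}" page="${3:-}"

  # Accept only integers from 1 to 100, the documented range for limit.
  case "$limit" in
    [1-9] | [1-9][0-9] | 100) ;;
    *) echo "limit must be an integer from 1 to 100" >&2; return 2 ;;
  esac

  # The cursor is opaque, so it is URL-encoded and never parsed.
  curl -fsS -G https://api.anthropic.com/v1/organizations/service_accounts \
    -H 'anthropic-version: 2026-10-21' \
    -H "Authorization: Bearer $ANTHROPIC_OAUTH_TOKEN" \
    --data-urlencode "limit=$limit" \
    --data-urlencode "include_archived=$include_archived" \
    ${page:+--data-urlencode "page=$page"}
}
```

For example, `fetch_service_accounts_page 50 true` requests the first page of up to 50 accounts, archived ones included.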

## Headers

- `"anthropic-version": optional string`

  The version of the Claude API you want to use.

  Read more about [versioning and the version history](https://platform.claude.com/docs/en/api/versioning?sdk=http).

- `"anthropic-beta": optional array of AnthropicBeta`

  The beta version or versions you want to use.

  - `string`

  - `"computer-use-2024-10-22"`

  - `"computer-use-2025-01-24"`

  - `"output-128k-2025-02-19"`

  - `"mcp-client-2025-04-04"`

  - `"mcp-client-2025-11-20"`

  - `"dev-full-thinking-2025-05-14"`

  - `"interleaved-thinking-2025-05-14"`

  - `"code-execution-2025-05-22"`

  - `"context-1m-2025-08-07"`

  - `"context-management-2025-06-27"`

  - `"model-context-window-exceeded-2025-08-26"`

  - `"fast-mode-2026-02-01"`

  - `"output-300k-2026-03-24"`

  - `"user-profiles-2026-03-24"`

  - `"user-profiles-2026-08-18"`

  - `"user-profiles-2026-09-04"`

  - `"advisor-tool-2026-03-01"`

  - `"managed-agents-2026-04-01"`

  - `"dreaming-2026-04-21"`

  - `"thinking-token-count-2026-05-13"`

  - `"server-side-fallback-2026-06-01"`

  - `"server-side-fallback-2026-07-01"`

  - `"fallback-credit-2026-06-01"`

  - `"fallback-credit-2026-07-01"`

  - `"agent-memory-2026-07-22"`

  - `"mid-conversation-tool-changes-2026-07-01"`

  - `"compact-2026-01-12"`

  - `"computer-use-2025-11-24"`

  - `"mcp-tunnels-2026-06-22"`

  - `"structured-outputs-2025-11-13"`

  - `"task-budgets-2026-03-13"`

  - `"thinking-display-updates-2026-08-18"`

  - `"mid-conversation-output-config-2026-07-01"`

  - `"thinking-binding-controls-2026-08-01"`

  - `"mid-conversation-system-clear-at-2026-08-21"`

  - `"compact-2026-09-04"`

  - `"inline-tools-2026-09-15"`

  - `"mcp-client-2026-09-15"`

  - `"ce-plugins-2026-09-01"`

  - `"spend-limit-reads-2026-09-26"`

  - `"telemetry-destinations-2026-08-11"`

  - `"webhooks-2026-10-07"`

  - `"admin-user-sign-out-2026-10-08"`

  - `"message-threads-2026-08-12"`

  - `"analytics-usage-cost-2026-08-24"`

  - `"experimental-claude-tag-2026-10-21"`

  - `"admin-ip-allowlist-2026-10-22"`

  - `"ce-claude-code-managed-settings-2026-10-06"`

  - `"ce-connectors-2026-09-16"`

  - `"ce-project-tags-2026-10-09"`

  - `"efs-2026-10-01"`

  - `"google-managed-data-controls-2026-09-01"`

  - `"mcp-client-2026-11-21"`

  - `"platform-efs-attestation-2026-11-05"`

  - `"resumption-2026-10-08"`

  - `"thinking-display-titles-2026-12-01"`

  - `"user-profiles-billing-2026-10-01"`
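
A short sketch of sending both headers, assuming that multiple beta values are serialized as one comma-separated header value. The function `list_with_headers` is hypothetical, and `ANTHROPIC_OAUTH_TOKEN` is a placeholder variable name.

```bash
# Hypothetical helper. Usage: list_with_headers <version> [beta ...]
# Assumption: ANTHROPIC_OAUTH_TOKEN (placeholder name) holds an org:admin OAuth token.
list_with_headers() {
  local version="$1" betas
  shift

  # Assumption: the array is sent as a comma-separated list.
  # IFS changes only inside the subshell, so later word splitting is unaffected.
  betas=$(IFS=,; printf '%s' "$*")

  # The anthropic-beta header is omitted when no beta names are given.
  curl -fsS https://api.anthropic.com/v1/organizations/service_accounts \
    -H "Authorization: Bearer $ANTHROPIC_OAUTH_TOKEN" \
    -H "anthropic-version: $version" \
    ${betas:+-H "anthropic-beta: $betas"}
}
```

Because `anthropic-beta` is optional, calling the function with only a version sends no beta header at all.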

## Returns

- `data: array of BetaServiceAccount`

  - `type: "service_account"`

    default: service_account

  - `id: string`

    Tagged ID of the service account.

  - `archived_at: string or null`

    When this service account was archived, or null if it is not archived.

    format: date-time

  - `archived_by_actor_id: string or null`

    Tagged ID (`user_`/`svac_`) of the actor that archived this service account.

  - `created_at: string`

    When this service account was created.

    format: date-time

  - `created_by_actor_id: string or null`

    Tagged ID (`user_`/`svac_`) of the actor that created this service account.

  - `description: string or null`

    Optional free-text description.

  - `name: string`

    Admin-chosen slug identifier.

  - `organization_role: "admin" or "developer"`

    Organization-level role. A token with the `org:admin` scope can do only what the service account's roles allow. Rules granting `org:admin` are managed in the Console.

    - `"admin"`

    - `"developer"`

  - `updated_at: string`

    When this service account was last updated.

    format: date-time

  - `updated_by_actor_id: string or null`

    Tagged ID (`user_`/`svac_`) of the actor that last updated this service account.

- `next_page: string or null`

  Opaque cursor for the next page, or null if there are no more results. Pass it as the `page` query parameter.
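
As one possible way to consume these fields, the sketch here lists active accounts with the `admin` role and classifies each creator by its ID prefix. It assumes `jq` is installed; the function name `active_admins` and the labels it prints are hypothetical.

```bash
# Hypothetical helper: reads one response body on stdin and prints
# id, name, and creator type as tab-separated columns.
active_admins() {
  jq -r '
    .data[]
    # A null archived_at means the account is not archived.
    | select(.archived_at == null and .organization_role == "admin")
    # created_by_actor_id is nullable, so substitute an empty string first.
    | (.created_by_actor_id // "") as $actor
    | [ .id,
        .name,
        (if   ($actor | startswith("user_")) then "user"
         elif ($actor | startswith("svac_")) then "service_account"
         else "unknown" end) ]
    | @tsv'
}
```

Pipe a response body into `active_admins`. The `archived_at` check matters only when the request set `include_archived=true`.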

## Example

```bash
curl https://api.anthropic.com/v1/organizations/service_accounts \
    -H 'anthropic-version: 2026-10-21' \
    -H "Authorization: Bearer $ANTHROPIC_API_KEY"
```

### Response (200)

```json
{
  "data": [
    {
      "id": "svac_01SDCCSbTxrXDpWc1phhtcfK",
      "archived_at": "2019-12-27T18:11:19.117Z",
      "archived_by_actor_id": "archived_by_actor_id",
      "created_at": "2024-10-30T23:58:27.427722Z",
      "created_by_actor_id": "created_by_actor_id",
      "description": "description",
      "name": "ci-deploy-bot",
      "organization_role": "admin",
      "type": "service_account",
      "updated_at": "2024-10-30T23:58:27.427722Z",
      "updated_by_actor_id": "updated_by_actor_id"
    }
  ],
  "next_page": "next_page"
}
```