---
title: List Session Resources
url: https://platform.claude.com/docs/en/api/beta/sessions/resources/list
---

# List Session Resources

**GET** `/v1/sessions/{session_id}/resources`

Lists the resources attached to a session: GitHub repositories, files, and memory stores.

## Path parameters

- `session_id: string`

  ID of the session whose resources to list.

## Query parameters

- `limit: optional number`

  Maximum number of resources to return per page, up to 1000. If omitted, all resources are returned.

  format: int32, maximum: 1000

- `page: optional string`

  Opaque cursor from a previous response's `next_page` field.
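
Because `page` is opaque and may contain characters such as `=`, it is safest to URL-encode it rather than paste it into the URL. The following is a minimal sketch of a single-page request that sends each query parameter only when it is set. The function name `list_resources_page` is hypothetical; the URL and headers are the ones used in the examples on this page.

```bash
# Hypothetical helper: fetch one page of resources.
# Usage: list_resources_page SESSION_ID [LIMIT] [PAGE]
list_resources_page() {
  local session_id="$1" limit="${2:-}" page="${3:-}"

  # Reuse the positional parameters as a list of optional curl arguments.
  set --
  if [ -n "$limit" ]; then
    set -- "$@" --data-urlencode "limit=$limit"
  fi
  if [ -n "$page" ]; then
    set -- "$@" --data-urlencode "page=$page"
  fi

  # -G sends the encoded fields as a query string on a GET request.
  curl -sS -G "https://api.anthropic.com/v1/sessions/$session_id/resources" \
    -H 'anthropic-version: 2026-10-21' \
    -H 'anthropic-beta: managed-agents-2026-04-01' \
    -H "Authorization: Bearer $ANTHROPIC_API_KEY" \
    "$@"
}
```

For example, `list_resources_page "$SESSION_ID" 50` requests up to 50 resources, and `list_resources_page "$SESSION_ID"` omits `limit` to request all of them.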

## Headers

- `"anthropic-version": optional string`

  The version of the Claude API you want to use.

  See [versioning and version history](https://platform.claude.com/docs/en/api/versioning?sdk=http) for details.

- `"anthropic-beta": optional array of AnthropicBeta`

  Although the header is typed as optional, this endpoint is in beta, so requests must include `managed-agents-2026-04-01` in it.

  - `string`

  - `"computer-use-2024-10-22"`

  - `"computer-use-2025-01-24"`

  - `"output-128k-2025-02-19"`

  - `"mcp-client-2025-04-04"`

  - `"mcp-client-2025-11-20"`

  - `"dev-full-thinking-2025-05-14"`

  - `"interleaved-thinking-2025-05-14"`

  - `"code-execution-2025-05-22"`

  - `"context-1m-2025-08-07"`

  - `"context-management-2025-06-27"`

  - `"model-context-window-exceeded-2025-08-26"`

  - `"fast-mode-2026-02-01"`

  - `"output-300k-2026-03-24"`

  - `"user-profiles-2026-03-24"`

  - `"user-profiles-2026-08-18"`

  - `"user-profiles-2026-09-04"`

  - `"advisor-tool-2026-03-01"`

  - `"managed-agents-2026-04-01"`

  - `"dreaming-2026-04-21"`

  - `"thinking-token-count-2026-05-13"`

  - `"server-side-fallback-2026-06-01"`

  - `"server-side-fallback-2026-07-01"`

  - `"fallback-credit-2026-06-01"`

  - `"fallback-credit-2026-07-01"`

  - `"agent-memory-2026-07-22"`

  - `"mid-conversation-tool-changes-2026-07-01"`

  - `"compact-2026-01-12"`

  - `"computer-use-2025-11-24"`

  - `"mcp-tunnels-2026-06-22"`

  - `"structured-outputs-2025-11-13"`

  - `"task-budgets-2026-03-13"`

  - `"thinking-display-updates-2026-08-18"`

  - `"mid-conversation-output-config-2026-07-01"`

  - `"thinking-binding-controls-2026-08-01"`

  - `"mid-conversation-system-clear-at-2026-08-21"`

  - `"compact-2026-09-04"`

  - `"inline-tools-2026-09-15"`

  - `"mcp-client-2026-09-15"`

  - `"ce-plugins-2026-09-01"`

  - `"spend-limit-reads-2026-09-26"`

  - `"telemetry-destinations-2026-08-11"`

  - `"webhooks-2026-10-07"`

  - `"admin-user-sign-out-2026-10-08"`

  - `"message-threads-2026-08-12"`

  - `"analytics-usage-cost-2026-08-24"`

  - `"experimental-claude-tag-2026-10-21"`

  - `"admin-ip-allowlist-2026-10-22"`

  - `"ce-claude-code-managed-settings-2026-10-06"`

  - `"ce-connectors-2026-09-16"`

  - `"ce-project-tags-2026-10-09"`

  - `"efs-2026-10-01"`

  - `"google-managed-data-controls-2026-09-01"`

  - `"mcp-client-2026-11-21"`

  - `"platform-efs-attestation-2026-11-05"`

  - `"resumption-2026-10-08"`

  - `"thinking-display-titles-2026-12-01"`

  - `"user-profiles-billing-2026-10-01"`

- `"anthropic-workspace-id": optional string`

  Selects the Workspace for this request. The value is a Workspace ID (for example, `wrkspc_011CZkZaBF1tNoB5wlCeusgy`).

  This header is needed only for credentials that can act on more than one Workspace. A credential that belongs to a specific Workspace may omit it; if the header is sent, it must match that Workspace.
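
The header rules above can be sketched as a small wrapper that always sends the required beta value and adds the Workspace header only when one is configured. It assumes that several `anthropic-beta` values can be sent as one comma-separated header; the function name and the `ANTHROPIC_WORKSPACE_ID` variable are hypothetical.

```bash
# Hypothetical helper: list resources, optionally with extra beta values.
# Usage: list_resources_with_betas SESSION_ID [EXTRA_BETA...]
list_resources_with_betas() {
  local session_id="$1"
  shift

  # Start from the required beta value and append any extras.
  # Assumption: multiple values are joined with commas in a single header.
  local betas='managed-agents-2026-04-01' beta
  for beta in "$@"; do
    betas="$betas,$beta"
  done
  set -- -H "anthropic-beta: $betas"

  # ANTHROPIC_WORKSPACE_ID is a hypothetical variable; skip the header if it is empty.
  if [ -n "${ANTHROPIC_WORKSPACE_ID:-}" ]; then
    set -- "$@" -H "anthropic-workspace-id: $ANTHROPIC_WORKSPACE_ID"
  fi

  curl -sS "https://api.anthropic.com/v1/sessions/$session_id/resources" \
    -H 'anthropic-version: 2026-10-21' \
    -H "Authorization: Bearer $ANTHROPIC_API_KEY" \
    "$@"
}
```

Leaving the Workspace header out when the variable is empty avoids sending a value that does not match a Workspace-scoped credential.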

## Returns

- `data: array of BetaManagedAgentsSessionResource`

  Resources for the session, ordered by `created_at`.

  - `BetaManagedAgentsGitHubRepositoryResource object`

    - `type: "github_repository"`

    - `id: string`

    - `created_at: string`

      Creation time, as an RFC 3339 timestamp.

      format: date-time

    - `mount_path: string`

    - `updated_at: string`

      Last update time, as an RFC 3339 timestamp.

      format: date-time

    - `url: string`

    - `checkout: optional BetaManagedAgentsBranchCheckout or BetaManagedAgentsCommitCheckout or null`

      - `BetaManagedAgentsBranchCheckout object`

        - `type: "branch"`

        - `name: string`

          Branch name to check out.

          minLength: 1, maxLength: 255

      - `BetaManagedAgentsCommitCheckout object`

        - `type: "commit"`

        - `sha: string`

          Full commit SHA to check out.

          minLength: 7, maxLength: 64, pattern: `^[0-9a-fA-F]+$`

  - `BetaManagedAgentsFileResource object`

    - `type: "file"`

    - `id: string`

    - `created_at: string`

      Creation time, as an RFC 3339 timestamp.

      format: date-time

    - `file_id: string`

    - `mount_path: string`

    - `updated_at: string`

      Last update time, as an RFC 3339 timestamp.

      format: date-time

  - `BetaManagedAgentsMemoryStoreResource object`

    A memory store attached to an agent session.

    - `type: "memory_store"`

    - `memory_store_id: string`

      The memory store ID (`memstore_...`). Must belong to the caller's organization and workspace.

      pattern: `^memstore_[a-zA-Z0-9_]+$`

    - `access: optional "read_write" or "read_only" or null`

      Access mode for the mounted store. Defaults to `read_write`. `read_only` mounts the store as a read-only filesystem.

      - `"read_write"`

      - `"read_only"`

    - `description: optional string`

      Description of the memory store, snapshotted at attach time. Rendered into the agent's system prompt. Empty string when the store has no description.

    - `instructions: optional string or null`

      Per-attachment guidance for the agent on how to use this store. Rendered into the memory section of the system prompt. Maximum 4096 characters.

      maxLength: 4096

    - `mount_path: optional string or null`

      Filesystem path where the store is mounted in the session container (for example, `/mnt/memory/user-preferences`). Derived from the store's name. Output-only.

    - `name: optional string or null`

      Display name of the memory store, snapshotted at attach time. Later edits to the store's name do not propagate to this resource.

- `next_page: optional string or null`

  Opaque cursor for the next page; pass it as the `page` query parameter. `null` when there are no more results.
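
One way to walk every page is to feed `next_page` back in as `page` until it is `null` or absent. The sketch below prints each raw response body; the function name and the page size of 100 are illustrative. It extracts the cursor with `sed`, assuming the key and its value appear on the same line and the cursor contains no double quotes.

```bash
# Hypothetical helper: print every page of resources for a session.
# Usage: list_all_resource_pages SESSION_ID
list_all_resource_pages() {
  local session_id="$1" page="" body
  while :; do
    # 100 is an illustrative page size; the documented maximum is 1000.
    set -- --data-urlencode 'limit=100'
    if [ -n "$page" ]; then
      set -- "$@" --data-urlencode "page=$page"
    fi

    # --fail makes curl exit non-zero on HTTP errors, which stops the loop.
    body=$(curl -sS --fail -G \
      "https://api.anthropic.com/v1/sessions/$session_id/resources" \
      -H 'anthropic-version: 2026-10-21' \
      -H 'anthropic-beta: managed-agents-2026-04-01' \
      -H "Authorization: Bearer $ANTHROPIC_API_KEY" \
      "$@") || return 1
    printf '%s\n' "$body"

    # Assumption: key and value share a line and the cursor has no quotes.
    # A null or missing next_page does not match, leaving $page empty.
    page=$(printf '%s\n' "$body" |
      sed -n 's/.*"next_page"[[:space:]]*:[[:space:]]*"\([^"]*\)".*/\1/p')
    [ -n "$page" ] || break
  done
}
```

The cursor is passed back unchanged and never decoded, since its format is opaque. Where `jq` is available, `jq -r '.next_page // empty'` is a sturdier replacement for the `sed` step.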

## Example

```bash
curl "https://api.anthropic.com/v1/sessions/$SESSION_ID/resources" \
    -H 'anthropic-version: 2026-10-21' \
    -H 'anthropic-beta: managed-agents-2026-04-01' \
    -H "Authorization: Bearer $ANTHROPIC_API_KEY"
```

### Response (200)

```json
{
  "data": [
    {
      "id": "sesrsc_011CZkZBJq5dWxk9fVLNcPht",
      "created_at": "2026-03-15T10:00:00Z",
      "file_id": "file_011CNha8iCJcU1wXNR6q4V8w",
      "mount_path": "/uploads/receipt.pdf",
      "type": "file",
      "updated_at": "2026-03-15T10:00:00Z"
    },
    {
      "id": "sesrsc_011CZkZCKr6eXym1gWMPdQiu",
      "created_at": "2026-03-15T10:00:00Z",
      "mount_path": "/workspace/example-repo",
      "type": "github_repository",
      "updated_at": "2026-03-15T10:00:00Z",
      "url": "https://github.com/example-org/example-repo",
      "checkout": {
        "name": "main",
        "type": "branch"
      }
    }
  ],
  "next_page": "page_MjAyNS0wNS0xNFQwMDowMDowMFo="
}
```
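
Entries in `data` have different fields depending on `type` (a `memory_store` entry, for instance, lists no `id` field), so a client typically branches on `type` before reading anything else. This is a minimal sketch that assumes `jq` is installed and that a `null` or missing `access` means the documented default, `read_write`; the function name and output layout are hypothetical.

```bash
# Hypothetical helper: read a response body on stdin and print one
# tab-separated line per resource: type, detail, mount path.
# Assumptions: jq is installed; a null or missing access means read_write.
# A null checkout prints "no checkout"; a null mount_path prints "-".
summarize_resources() {
  jq -r '
    .data[]
    | [ .type,
        (if .type == "file" then .file_id
         elif .type == "github_repository" then
           .url + " (" + (.checkout.name // .checkout.sha // "no checkout") + ")"
         elif .type == "memory_store" then
           .memory_store_id + " (" + (.access // "read_write") + ")"
         else "unknown" end),
        (.mount_path // "-") ]
    | @tsv'
}
```

Pipe a response body into `summarize_resources` to use it. The `else` branch keeps the filter working on an unrecognized `type`.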

## Example (Claude Platform on AWS)

```bash
# --aws-sigv4 requires curl 7.75.0 or later.
curl "https://aws-external-anthropic.$AWS_REGION.api.aws/v1/sessions/$SESSION_ID/resources" \
    -H 'anthropic-version: 2026-10-21' \
    -H 'anthropic-beta: managed-agents-2026-04-01' \
    --aws-sigv4 "aws:amz:$AWS_REGION:aws-external-anthropic" \
    --user "$AWS_ACCESS_KEY_ID:$AWS_SECRET_ACCESS_KEY" \
    -H "x-amz-security-token: $AWS_SESSION_TOKEN" \
    -H "anthropic-workspace-id: $ANTHROPIC_AWS_WORKSPACE_ID"
```

## Example (Google Cloud, Anthropic managed)

```bash
curl "https://claude.googleapis.com/v1/projects/$ANTHROPIC_GOOGLE_CLOUD_PROJECT/locations/global/workspaces/$ANTHROPIC_GOOGLE_CLOUD_WORKSPACE_ID/invoke/v1/sessions/$SESSION_ID/resources" \
    -H 'anthropic-version: 2026-10-21' \
    -H 'anthropic-beta: managed-agents-2026-04-01' \
    -H "Authorization: Bearer $(gcloud auth application-default print-access-token)"
```