---
title: List Session Threads (Amazon Bedrock)
url: https://platform.claude.com/docs/en/api/beta/bedrock/sessions/threads/list
---

# List Session Threads (Amazon Bedrock)

**GET** `/anthropic/v1/sessions/{session_id}/threads`

Lists the threads in a session.

## Path parameters

- `session_id: string`

  Session ID to list threads for.

## Query parameters

- `limit: optional number`

  Maximum results per page, from 1 to 1000. The default is not fixed, so send this field if you need a known page size.

  format: int32, maximum: 1000

- `page: optional string`

  Opaque pagination cursor from a previous response's `next_page`. Pagination is forward-only.
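
Because the cursor only moves forward, a client collects every thread by feeding each `next_page` value back in as `page`. The following is a minimal sketch of that loop. The helper names (`threads_path`, `iter_threads`) and the `fetch_json` callback are hypothetical. `next_page` is a top-level response field that is omitted on the last page.

```python
from collections.abc import Callable, Iterator
from typing import Any, Optional
from urllib.parse import quote, urlencode


def threads_path(session_id: str, limit: int, page: Optional[str] = None) -> str:
    """Hypothetical helper: build the request path and query string."""
    if not 1 <= limit <= 1000:
        raise ValueError("limit must be between 1 and 1000")
    params: dict[str, Any] = {"limit": limit}
    if page is not None:
        params["page"] = page  # Opaque cursor: sent back without parsing it.
    encoded_id = quote(session_id, safe="")
    return f"/anthropic/v1/sessions/{encoded_id}/threads?{urlencode(params)}"


def iter_threads(
    fetch_json: Callable[[str], dict[str, Any]],  # Hypothetical: path -> parsed JSON.
    session_id: str,
    limit: int = 100,
) -> Iterator[dict[str, Any]]:
    """Hypothetical helper: yield threads from every page, in response order."""
    page: Optional[str] = None
    while True:
        body = fetch_json(threads_path(session_id, limit, page))
        yield from body["data"]
        # next_page is omitted when there are no more results.
        page = body.get("next_page")
        if not page:
            return
```

The sketch always sends `limit` so the page size stays predictable even though the server default is not fixed.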

## Headers

- `"anthropic-version": optional string`

  The version of the Claude API you want to use.

  Read more about [versioning and our version history](https://platform.claude.com/docs/en/api/versioning?sdk=http).

- `"anthropic-beta": optional array of AnthropicBeta`

  This endpoint is in beta: requests must send `managed-agents-2026-04-01` in this header.

  - `string`

  - `"computer-use-2024-10-22"`

  - `"computer-use-2025-01-24"`

  - `"output-128k-2025-02-19"`

  - `"mcp-client-2025-04-04"`

  - `"mcp-client-2025-11-20"`

  - `"dev-full-thinking-2025-05-14"`

  - `"interleaved-thinking-2025-05-14"`

  - `"code-execution-2025-05-22"`

  - `"context-1m-2025-08-07"`

  - `"context-management-2025-06-27"`

  - `"model-context-window-exceeded-2025-08-26"`

  - `"fast-mode-2026-02-01"`

  - `"output-300k-2026-03-24"`

  - `"user-profiles-2026-03-24"`

  - `"user-profiles-2026-08-18"`

  - `"user-profiles-2026-09-04"`

  - `"advisor-tool-2026-03-01"`

  - `"managed-agents-2026-04-01"`

  - `"dreaming-2026-04-21"`

  - `"thinking-token-count-2026-05-13"`

  - `"server-side-fallback-2026-06-01"`

  - `"server-side-fallback-2026-07-01"`

  - `"fallback-credit-2026-06-01"`

  - `"fallback-credit-2026-07-01"`

  - `"agent-memory-2026-07-22"`

  - `"mid-conversation-tool-changes-2026-07-01"`

  - `"compact-2026-01-12"`

  - `"computer-use-2025-11-24"`

  - `"mcp-tunnels-2026-06-22"`

  - `"structured-outputs-2025-11-13"`

  - `"task-budgets-2026-03-13"`

  - `"thinking-display-updates-2026-08-18"`

  - `"mid-conversation-output-config-2026-07-01"`

  - `"thinking-binding-controls-2026-08-01"`

  - `"mid-conversation-system-clear-at-2026-08-21"`

  - `"compact-2026-09-04"`

  - `"inline-tools-2026-09-15"`

  - `"mcp-client-2026-09-15"`

  - `"ce-plugins-2026-09-01"`

  - `"spend-limit-reads-2026-09-26"`

  - `"telemetry-destinations-2026-08-11"`

  - `"webhooks-2026-10-07"`

  - `"admin-user-sign-out-2026-10-08"`

  - `"message-threads-2026-08-12"`

  - `"analytics-usage-cost-2026-08-24"`

  - `"experimental-claude-tag-2026-10-21"`

  - `"admin-ip-allowlist-2026-10-22"`

  - `"ce-claude-code-managed-settings-2026-10-06"`

  - `"ce-connectors-2026-09-16"`

  - `"ce-project-tags-2026-10-09"`

  - `"efs-2026-10-01"`

  - `"google-managed-data-controls-2026-09-01"`

  - `"mcp-client-2026-11-21"`

  - `"platform-efs-attestation-2026-11-05"`

  - `"resumption-2026-10-08"`

  - `"thinking-display-titles-2026-12-01"`

  - `"user-profiles-billing-2026-10-01"`
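
The required beta value is easy to drop when other betas are added, so this minimal sketch builds (but does not send) a request that always includes it. The `build_request` helper and the base URL are hypothetical, multiple beta values are joined with commas in a single header, and authentication is omitted; the example on this page signs the request with AWS SigV4.

```python
from collections.abc import Iterable
from typing import Optional
from urllib.parse import quote
from urllib.request import Request

REQUIRED_BETA = "managed-agents-2026-04-01"


def build_request(
    base_url: str,
    session_id: str,
    extra_betas: Iterable[str] = (),
    version: Optional[str] = None,
) -> Request:
    """Hypothetical helper: build an unauthenticated GET request."""
    # dict.fromkeys removes duplicates while keeping the required beta first.
    betas = list(dict.fromkeys([REQUIRED_BETA, *extra_betas]))
    # Multiple betas go in one header, separated by commas.
    headers = {"anthropic-beta": ",".join(betas)}
    if version is not None:
        headers["anthropic-version"] = version
    encoded_id = quote(session_id, safe="")
    root = base_url.rstrip("/")
    url = f"{root}/anthropic/v1/sessions/{encoded_id}/threads"
    return Request(url, headers=headers, method="GET")


# Placeholder base URL and session ID; add credentials before sending.
request = build_request("https://example.invalid", "my-session-id")
print(request.get_method(), request.full_url)
```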

## Returns

- `data: array of BetaManagedAgentsBedrockSessionThread`

  Threads in the session: the primary thread first, then child threads in spawn order.

  - `type: "session_thread"`

  - `id: string`

    Unique identifier for this thread.

    pattern: ^sthr_(local_)?01[1-9A-HJ-NP-Za-km-z]{22}$

  - `agent: BetaManagedAgentsBedrockSessionThreadAgentEntry`

    Resolved agent definition for this thread. Snapshot of the agent at thread creation time.

    - `BetaManagedAgentsBedrockSessionThreadAgent object`

      Resolved `agent` definition for a single `session_thread` on Amazon Bedrock. Snapshot of the agent at thread creation time. The multiagent roster is not repeated here; read it from the session's `agent`.

      - `type: "agent"`

      - `id: string`

        Unique identifier of the agent.

      - `description: string or null`

        Description of what the agent does. Null if unset.

      - `mcp_servers: array of BetaManagedAgentsGatewayMCPServer`

        MCP servers the agent connects to.

        - `BetaManagedAgentsAWSAgentCoreGatewayMCPServer object`

          MCP server connection through an Amazon Bedrock AgentCore gateway, as returned in API responses.

          - `type: "aws_agentcore_gateway"`

          - `gateway_arn: string`

            ARN of the gateway.

          - `name: string`

            Unique name of this server, referenced by `mcp_toolset` configurations.

      - `model: BetaManagedAgentsModelConfig`

        Model the agent uses.

        - `id: BetaManagedAgentsModel`

          The model that will power your agent.

          See [models](https://docs.anthropic.com/en/docs/models-overview) for additional details and options.

          - `"claude-opus-5-6"`

            Powerful intelligence for coding, knowledge work, and long-running agents

          - `"claude-sonnet-5-6"`

            Efficient model for coding and agents

          - `"claude-fable-5-2"`

            Built for the most ambitious work in coding, enterprise workflows, and the sciences

          - `"claude-haiku-5-5"`

            Fastest model for high-volume, real-time tasks

          - `"claude-sonnet-5-5"`

            Efficient model for coding and agents

          - `"claude-opus-5-5"`

            Powerful intelligence for coding, knowledge work, and long-running agents

          - `"claude-fable-5-1"`

            Frontier intelligence for ambitious tasks across coding, scientific discovery, and enterprise workflows

          - `"claude-sonnet-5"`

            Efficient model for coding and agents

          - `"claude-fable-5"`

            Next generation of intelligence for the hardest knowledge work and coding problems

          - `"claude-opus-5"`

            Powerful intelligence for long-running agents and coding

          - `"claude-opus-4-8"`

            Powerful intelligence for long-running agents and coding

          - `"claude-opus-4-7"`

            Powerful intelligence for long-running agents and coding

          - `"claude-opus-4-6"`

            Powerful intelligence for long-running agents and coding

          - `"claude-sonnet-4-6"`

            Best combination of speed and intelligence

          - `"claude-haiku-4-5"`

          - `"claude-haiku-4-5-20251001"`

          - `"claude-opus-4-5"`

            **Deprecated**: Will reach end-of-life on January 22, 2027. Please migrate to `claude-opus-5-5`. Visit https://docs.anthropic.com/en/docs/resources/model-deprecations for more information.

            Powerful intelligence for long-running agents and coding

          - `"claude-opus-4-5-20251101"`

            **Deprecated**: Will reach end-of-life on January 22, 2027. Please migrate to `claude-opus-5-5`. Visit https://docs.anthropic.com/en/docs/resources/model-deprecations for more information.

            Powerful intelligence for long-running agents and coding

          - `string`

        - `effort: optional BetaManagedAgentsEffortLow or BetaManagedAgentsEffortMedium or BetaManagedAgentsEffortHigh or 2 more`

          How hard Claude works on each inference call. One of `low`, `medium`, `high`, `xhigh`, `max`. Always present; resolved to the per-model default at save time when not supplied.

          - `BetaManagedAgentsEffortLow object`

            Low effort. Favors latency over reasoning depth.

            - `type: "low"`

          - `BetaManagedAgentsEffortMedium object`

            Medium effort. Balances latency and reasoning depth.

            - `type: "medium"`

          - `BetaManagedAgentsEffortHigh object`

            High effort. Favors reasoning depth.

            - `type: "high"`

          - `BetaManagedAgentsEffortXHigh object`

            Extra-high effort. Not all models accept this level.

            - `type: "xhigh"`

          - `BetaManagedAgentsEffortMax object`

            Maximum effort. Favors reasoning depth over latency.

            - `type: "max"`

        - `inference_geo: optional string`

          Geographic region for model inference. When unset, requests fall back to the workspace's `default_inference_geo`.

        - `speed: optional "standard" or "fast"`

          Inference speed mode. `fast` provides significantly faster output token generation at premium pricing. Defaults to `standard`. Not all models support `fast`; invalid combinations are rejected at create time.

          - `"standard"`

          - `"fast"`

      - `name: string`

        Human-readable name of the agent.

      - `skills: array of BetaManagedAgentsSandboxSkill`

        Folders of skills available to the agent, with `{session_id}` filled in.

        - `BetaManagedAgentsSandboxPathSkill object`

          A folder in the session's sandbox that contains skills, as returned in API responses.

          - `type: "sandbox_path"`

          - `path: string`

            Absolute path of the folder.

        - `BetaManagedAgentsS3MountSkill object`

          An S3 folder that contains skills, as returned in API responses.

          - `type: "s3_mount"`

          - `mount_path: string`

            Where the folder is mounted in the sandbox.

          - `region: string`

            AWS Region of the bucket.

          - `s3_uri: string`

            The S3 folder, with exactly one trailing `/`. `{session_id}` is returned as written.

      - `system: string or null`

        System prompt. Null if unset.

      - `tools: array of BetaManagedAgentsBedrockAgentTool`

        Tool configurations available to the agent.

        - `BetaManagedAgentsAgentToolset20260401 object`

          - `type: "agent_toolset_20260401"`

          - `configs: array of BetaManagedAgentsAgentToolConfig`

            - `BetaManagedAgentsBashToolConfig object`

              Configuration for the bash tool.

              - `type: "bash"`

              - `enabled: boolean`

              - `name: "bash"`

              - `permission_policy: BetaManagedAgentsAlwaysAllowPolicy or BetaManagedAgentsAlwaysAskPolicy or BetaManagedAgentsAutoPolicy`

                Permission policy for tool execution.

                - `BetaManagedAgentsAlwaysAllowPolicy object`

                  Tool calls are automatically approved without user confirmation.

                  - `type: "always_allow"`

                - `BetaManagedAgentsAlwaysAskPolicy object`

                  Tool calls require user confirmation before execution.

                  - `type: "always_ask"`

                - `BetaManagedAgentsAutoPolicy object`

                  The server decides each tool call individually, judging from the tool, its input, and the session content so far whether the call is safe to execute or high-risk. A call judged safe evaluates to allow, and a call judged high-risk evaluates to deny. A call the server cannot judge evaluates to ask or, for some causes, to deny (for example, when the organization is out of credits or has reached a spend limit).

                  - `type: "auto"`

            - `BetaManagedAgentsEditToolConfig object`

              Configuration for the edit tool.

              - `type: "edit"`

              - `enabled: boolean`

              - `name: "edit"`

              - `permission_policy: BetaManagedAgentsAlwaysAllowPolicy or BetaManagedAgentsAlwaysAskPolicy or BetaManagedAgentsAutoPolicy`

                Permission policy for tool execution.

                - `BetaManagedAgentsAlwaysAllowPolicy object`

                  Tool calls are automatically approved without user confirmation.

                - `BetaManagedAgentsAlwaysAskPolicy object`

                  Tool calls require user confirmation before execution.

                - `BetaManagedAgentsAutoPolicy object`

                  The server decides each tool call individually, judging from the tool, its input, and the session content so far whether the call is safe to execute or high-risk. A call judged safe evaluates to allow, and a call judged high-risk evaluates to deny. A call the server cannot judge evaluates to ask or, for some causes, to deny (for example, when the organization is out of credits or has reached a spend limit).

            - `BetaManagedAgentsReadToolConfig object`

              Configuration for the read tool.

              - `type: "read"`

              - `enabled: boolean`

              - `name: "read"`

              - `permission_policy: BetaManagedAgentsAlwaysAllowPolicy or BetaManagedAgentsAlwaysAskPolicy or BetaManagedAgentsAutoPolicy`

                Permission policy for tool execution.

                - `BetaManagedAgentsAlwaysAllowPolicy object`

                  Tool calls are automatically approved without user confirmation.

                - `BetaManagedAgentsAlwaysAskPolicy object`

                  Tool calls require user confirmation before execution.

                - `BetaManagedAgentsAutoPolicy object`

                  The server decides each tool call individually, judging from the tool, its input, and the session content so far whether the call is safe to execute or high-risk. A call judged safe evaluates to allow, and a call judged high-risk evaluates to deny. A call the server cannot judge evaluates to ask or, for some causes, to deny (for example, when the organization is out of credits or has reached a spend limit).

            - `BetaManagedAgentsWriteToolConfig object`

              Configuration for the write tool.

              - `type: "write"`

              - `enabled: boolean`

              - `name: "write"`

              - `permission_policy: BetaManagedAgentsAlwaysAllowPolicy or BetaManagedAgentsAlwaysAskPolicy or BetaManagedAgentsAutoPolicy`

                Permission policy for tool execution.

                - `BetaManagedAgentsAlwaysAllowPolicy object`

                  Tool calls are automatically approved without user confirmation.

                - `BetaManagedAgentsAlwaysAskPolicy object`

                  Tool calls require user confirmation before execution.

                - `BetaManagedAgentsAutoPolicy object`

                  The server decides each tool call individually, judging from the tool, its input, and the session content so far whether the call is safe to execute or high-risk. A call judged safe evaluates to allow, and a call judged high-risk evaluates to deny. A call the server cannot judge evaluates to ask or, for some causes, to deny (for example, when the organization is out of credits or has reached a spend limit).

            - `BetaManagedAgentsGlobToolConfig object`

              Configuration for the glob tool.

              - `type: "glob"`

              - `enabled: boolean`

              - `name: "glob"`

              - `permission_policy: BetaManagedAgentsAlwaysAllowPolicy or BetaManagedAgentsAlwaysAskPolicy or BetaManagedAgentsAutoPolicy`

                Permission policy for tool execution.

                - `BetaManagedAgentsAlwaysAllowPolicy object`

                  Tool calls are automatically approved without user confirmation.

                - `BetaManagedAgentsAlwaysAskPolicy object`

                  Tool calls require user confirmation before execution.

                - `BetaManagedAgentsAutoPolicy object`

                  The server decides each tool call individually, judging from the tool, its input, and the session content so far whether the call is safe to execute or high-risk. A call judged safe evaluates to allow, and a call judged high-risk evaluates to deny. A call the server cannot judge evaluates to ask or, for some causes, to deny (for example, when the organization is out of credits or has reached a spend limit).

            - `BetaManagedAgentsGrepToolConfig object`

              Configuration for the grep tool.

              - `type: "grep"`

              - `enabled: boolean`

              - `name: "grep"`

              - `permission_policy: BetaManagedAgentsAlwaysAllowPolicy or BetaManagedAgentsAlwaysAskPolicy or BetaManagedAgentsAutoPolicy`

                Permission policy for tool execution.

                - `BetaManagedAgentsAlwaysAllowPolicy object`

                  Tool calls are automatically approved without user confirmation.

                - `BetaManagedAgentsAlwaysAskPolicy object`

                  Tool calls require user confirmation before execution.

                - `BetaManagedAgentsAutoPolicy object`

                  The server decides each tool call individually, judging from the tool, its input, and the session content so far whether the call is safe to execute or high-risk. A call judged safe evaluates to allow, and a call judged high-risk evaluates to deny. A call the server cannot judge evaluates to ask or, for some causes, to deny (for example, when the organization is out of credits or has reached a spend limit).

            - `BetaManagedAgentsWebFetchToolConfig object`

              Configuration for the `web_fetch` tool.

              - `type: "web_fetch"`

              - `enabled: boolean`

              - `name: "web_fetch"`

              - `permission_policy: BetaManagedAgentsAlwaysAllowPolicy or BetaManagedAgentsAlwaysAskPolicy or BetaManagedAgentsAutoPolicy`

                Permission policy for tool execution.

                - `BetaManagedAgentsAlwaysAllowPolicy object`

                  Tool calls are automatically approved without user confirmation.

                - `BetaManagedAgentsAlwaysAskPolicy object`

                  Tool calls require user confirmation before execution.

                - `BetaManagedAgentsAutoPolicy object`

                  The server decides each tool call individually, judging from the tool, its input, and the session content so far whether the call is safe to execute or high-risk. A call judged safe evaluates to allow, and a call judged high-risk evaluates to deny. A call the server cannot judge evaluates to ask or, for some causes, to deny (for example, when the organization is out of credits or has reached a spend limit).

              - `url_sources: BetaManagedAgentsWebFetchURLSources or null`

                Which sources contribute URLs the tool may fetch, always in the object form. Null when not set, which allows every source.

                - `client_tool_results: BetaManagedAgentsWebFetchURLSourceToolFilter or null`

                  Which custom tools' results contribute URLs that may be fetched. Null when not set, which allows every custom tool's results.

                  - `BetaManagedAgentsWebFetchURLSourceAll object`

                    Every URL from this source may be fetched. This is the default.

                    - `type: "all"`

                  - `BetaManagedAgentsWebFetchURLSourceNone object`

                    This source contributes no URLs that may be fetched.

                    - `type: "none"`

                  - `BetaManagedAgentsWebFetchURLSourceOnly object`

                    Only the named tools' results contribute URLs that may be fetched.

                    - `type: "only"`

                    - `tools: array of BetaManagedAgentsWebFetchURLSourceToolReference`

                      The tools whose results contribute. Between 1 and 128 entries, each with a unique name. An empty list is rejected; use `"none"` to exclude every tool's results.

                      - `type: "tool_reference"`

                        Must be "tool_reference".

                      - `name: string`

                        Name of the tool. Matched exactly, including case.

                        minLength: 1, maxLength: 128

                  - `BetaManagedAgentsWebFetchURLSourceExcept object`

                    Every tool's results contribute URLs that may be fetched, except the named tools' results.

                    - `type: "except"`

                    - `tools: array of BetaManagedAgentsWebFetchURLSourceToolReference`

                      The tools whose results do not contribute. Between 1 and 128 entries, each with a unique name. An empty list is rejected; use `"all"` to include every tool's results.

                      - `type: "tool_reference"`

                        Must be "tool_reference".

                      - `name: string`

                        Name of the tool. Matched exactly, including case.

                        minLength: 1, maxLength: 128

                - `server_tool_results: BetaManagedAgentsWebFetchURLSourceToolFilter or null`

                  Which of the `web_search` and `web_fetch` tools' results contribute URLs that may be fetched. Null when not set, which allows both.

                - `user_input: BetaManagedAgentsWebFetchURLSourceUserInput or null`

                  Whether URLs in the text of user messages may be fetched. Null when not set, which allows them.

                  - `BetaManagedAgentsWebFetchURLSourceAll object`

                    Every URL from this source may be fetched. This is the default.

                  - `BetaManagedAgentsWebFetchURLSourceNone object`

                    This source contributes no URLs that may be fetched.

              - `allowed_domains: optional array of string`

              - `blocked_domains: optional array of string`

              - `max_content_tokens: optional number or null`

                format: int32

            - `BetaManagedAgentsWebSearchToolConfig object`

              Configuration for the `web_search` tool.

              - `type: "web_search"`

              - `enabled: boolean`

              - `name: "web_search"`

              - `permission_policy: BetaManagedAgentsAlwaysAllowPolicy or BetaManagedAgentsAlwaysAskPolicy or BetaManagedAgentsAutoPolicy`

                Permission policy for tool execution.

                - `BetaManagedAgentsAlwaysAllowPolicy object`

                  Tool calls are automatically approved without user confirmation.

                - `BetaManagedAgentsAlwaysAskPolicy object`

                  Tool calls require user confirmation before execution.

                - `BetaManagedAgentsAutoPolicy object`

                  The server decides each tool call individually, judging from the tool, its input, and the session content so far whether the call is safe to execute or high-risk. A call judged safe evaluates to allow, and a call judged high-risk evaluates to deny. A call the server cannot judge evaluates to ask or, for some causes, to deny (for example, when the organization is out of credits or has reached a spend limit).

              - `allowed_domains: optional array of string`

              - `blocked_domains: optional array of string`

              - `user_location: optional BetaManagedAgentsUserLocation or null`

                Approximate user location for search result localization.

                - `type: "approximate"`

                  Location precision. Only "approximate" is supported.

                - `city: optional string or null`

                  City name.

                  minLength: 1, maxLength: 255

                - `country: optional string or null`

                  Two-letter ISO 3166-1 country code, uppercase.

                  pattern: ^[A-Z]{2}$

                - `region: optional string or null`

                  Region or state name.

                  minLength: 1, maxLength: 255

                - `timezone: optional string or null`

                  IANA timezone identifier, e.g. "America/Los_Angeles".

                  minLength: 1, maxLength: 255

          - `default_config: BetaManagedAgentsAgentToolsetDefaultConfig`

            Resolved default configuration for agent tools.

            - `enabled: boolean`

            - `permission_policy: BetaManagedAgentsAlwaysAllowPolicy or BetaManagedAgentsAlwaysAskPolicy or BetaManagedAgentsAutoPolicy`

              Permission policy for tool execution.

              - `BetaManagedAgentsAlwaysAllowPolicy object`

                Tool calls are automatically approved without user confirmation.

              - `BetaManagedAgentsAlwaysAskPolicy object`

                Tool calls require user confirmation before execution.

              - `BetaManagedAgentsAutoPolicy object`

                The server decides each tool call individually, judging from the tool, its input, and the session content so far whether the call is safe to execute or high-risk. A call judged safe evaluates to allow, and a call judged high-risk evaluates to deny. A call the server cannot judge evaluates to ask or, for some causes, to deny (for example, when the organization is out of credits or has reached a spend limit).

        - `BetaManagedAgentsMCPToolset object`

          - `type: "mcp_toolset"`

          - `configs: array of BetaManagedAgentsMCPToolConfig`

            - `enabled: boolean`

            - `name: string`

            - `permission_policy: BetaManagedAgentsAlwaysAllowPolicy or BetaManagedAgentsAlwaysAskPolicy or BetaManagedAgentsAutoPolicy`

              Permission policy for tool execution.

              - `BetaManagedAgentsAlwaysAllowPolicy object`

                Tool calls are automatically approved without user confirmation.

              - `BetaManagedAgentsAlwaysAskPolicy object`

                Tool calls require user confirmation before execution.

              - `BetaManagedAgentsAutoPolicy object`

                The server decides each tool call individually, judging from the tool, its input, and the session content so far whether the call is safe to execute or high-risk. A call judged safe evaluates to allow, and a call judged high-risk evaluates to deny. A call the server cannot judge evaluates to ask or, for some causes, to deny (for example, when the organization is out of credits or has reached a spend limit).

          - `default_config: BetaManagedAgentsMCPToolsetDefaultConfig`

            Resolved default configuration for all tools from an MCP server.

            - `enabled: boolean`

            - `permission_policy: BetaManagedAgentsAlwaysAllowPolicy or BetaManagedAgentsAlwaysAskPolicy or BetaManagedAgentsAutoPolicy`

              Permission policy for tool execution.

              - `BetaManagedAgentsAlwaysAllowPolicy object`

                Tool calls are automatically approved without user confirmation.

              - `BetaManagedAgentsAlwaysAskPolicy object`

                Tool calls require user confirmation before execution.

              - `BetaManagedAgentsAutoPolicy object`

                The server decides each tool call individually, judging from the tool, its input, and the session content so far whether the call is safe to execute or high-risk. A call judged safe evaluates to allow, and a call judged high-risk evaluates to deny. A call the server cannot judge evaluates to ask or, for some causes, to deny (for example, when the organization is out of credits or has reached a spend limit).

          - `mcp_server_name: string`

        - `BetaManagedAgentsCustomTool object`

          A custom tool, as returned in API responses.

          - `type: "custom"`

          - `description: string`

          - `input_schema: BetaManagedAgentsCustomToolInputSchema`

            JSON Schema for custom tool input parameters.

            - `type: "object"`

            - `properties: optional map[unknown] or null`

            - `required: optional array of string or null`

          - `name: string`

          - `permission_policy: optional BetaManagedAgentsAlwaysAllowPolicy or BetaManagedAgentsAlwaysAskPolicy or BetaManagedAgentsAutoPolicy`

            Permission policy for this tool. Can be absent when none was set, in which case `always_allow` applies.

            - `BetaManagedAgentsAlwaysAllowPolicy object`

              Tool calls are automatically approved without user confirmation.

            - `BetaManagedAgentsAlwaysAskPolicy object`

              Tool calls require user confirmation before execution.

            - `BetaManagedAgentsAutoPolicy object`

              The server decides each tool call individually, judging from the tool, its input, and the session content so far whether the call is safe to execute or high-risk. A call judged safe evaluates to allow, and a call judged high-risk evaluates to deny. A call the server cannot judge evaluates to ask or, for some causes, to deny (for example, when the organization is out of credits or has reached a spend limit).

        - `BetaManagedAgentsMemoryToolset20261030 object`

          The memory toolset of an agent, with every default filled in.

          - `type: "memory_toolset_20261030"`

          - `configs: array of BetaManagedAgentsMemoryToolConfig`

            The entries sent in the request, in the order they were sent. Empty if none were sent.

            - `type: BetaManagedAgentsMemoryToolName`

              The same value as `name`.

              - `"memory_list"`

              - `"memory_read"`

              - `"memory_search"`

              - `"memory_write"`

              - `"memory_str_replace"`

              - `"memory_append"`

              - `"memory_delete"`

            - `enabled: boolean`

            - `name: BetaManagedAgentsMemoryToolName`

              Memory tool identifier. `memory_list`, `memory_read`, and `memory_search` are read tools. `memory_write`, `memory_str_replace`, `memory_append`, and `memory_delete` are write tools.

            - `permission_policy: BetaManagedAgentsAlwaysAllowPolicy or BetaManagedAgentsAlwaysAskPolicy or BetaManagedAgentsAutoPolicy`

              Permission policy for tool execution.

              - `BetaManagedAgentsAlwaysAllowPolicy object`

                Tool calls are automatically approved without user confirmation.

              - `BetaManagedAgentsAlwaysAskPolicy object`

                Tool calls require user confirmation before execution.

              - `BetaManagedAgentsAutoPolicy object`

                The server decides each tool call individually, judging from the tool, its input, and the session content so far whether the call is safe to execute or high-risk. A call judged safe evaluates to allow, and a call judged high-risk evaluates to deny. A call the server cannot judge evaluates to ask or, for some causes, to deny (for example, when the organization is out of credits or has reached a spend limit).

          - `default_config: BetaManagedAgentsAgentToolsetDefaultConfig`

            Resolved default configuration for agent tools.

      - `version: number`

        Version of the agent the snapshot was taken from.

        format: int32

  - `archived_at: string or null`

    When the thread was archived. Null if not archived.

    format: date-time

  - `created_at: string`

    When the thread was created.

    format: date-time

  - `parent_thread_id: string or null`

    ID of the thread that spawned this thread. Null for the primary thread.

    pattern: ^sthr_(local_)?01[1-9A-HJ-NP-Za-km-z]{22}$

  - `session_id: string`

    ID of the session this thread belongs to.

  - `stats: BetaManagedAgentsSessionThreadStats or null`

    Timing statistics for this thread. Null until the thread first runs.

    - `active_seconds: optional number`

      Cumulative time in seconds the thread spent actively running. Excludes idle time.

      format: double

    - `duration_seconds: optional number`

      Elapsed time in seconds since the thread was created. For archived threads, frozen at the final update.

      format: double

    - `startup_seconds: optional number`

      Time in seconds the thread took to begin running. Zero for child threads, which start immediately.

      format: double

  - `status: BetaManagedAgentsSessionThreadStatus`

    Current execution status of the thread.

    - `"running"`

    - `"idle"`

    - `"rescheduling"`

    - `"terminated"`

  - `updated_at: string`

    When the thread was last updated.

    format: date-time

  - `usage: BetaManagedAgentsSessionThreadUsage or null`

    Cumulative token usage for this thread. Null until the thread first runs.

    - `active_seconds: optional number`

      Cumulative time in seconds this thread spent in the `running` status. Equal to `stats.active_seconds`; repeated here so that a thread's usage includes every quantity its cost is priced on.

      format: double

    - `cache_creation: optional BetaManagedAgentsCacheCreationUsage`

      Tokens used to create prompt cache entries, broken down by cache TTL.

      - `ephemeral_1h_input_tokens: optional number`

        Tokens used to create 1-hour ephemeral cache entries.

        format: int64

      - `ephemeral_5m_input_tokens: optional number`

        Tokens used to create 5-minute ephemeral cache entries.

        format: int64

    - `cache_read_input_tokens: optional number`

      Total tokens read from prompt cache.

      format: int64

    - `input_tokens: optional number`

      Total input tokens consumed across all turns.

      format: int64

    - `list_cost: optional BetaMonetaryAmount or null`

      Cumulative list cost of this thread across all turns, priced at public list rates. Absent until cost tracking is available for the thread. Per-thread costs do not sum exactly to the session figure, because each figure is rounded to the nearest cent independently and the session's aggregate `usage.list_cost` also includes session runtime. The session figure is authoritative, and budgets are enforced against it.

      - `amount: string`

        Amount in minor units of the currency, as an integer decimal string with no leading zeros: "2500" is $25.00 and "50" is fifty cents. The value is a string rather than a number so that no floating-point rounding is ever applied.

        maxLength: 19, pattern: ^(0|[1-9]\d*)$

      - `currency: BetaCurrency`

        Uppercase ISO 4217 currency code. `USD` is currently the only supported currency; the accepted set is closed and grows only when a new currency is priced.

    - `output_tokens: optional number`

      Total output tokens generated across all turns.

      format: int64

    - `server_tool_use: optional BetaManagedAgentsServerToolUsage or null`

      Cumulative server-executed tool usage across all turns of this thread. Absent until server-tool tracking is available for the thread.

      - `web_fetch_requests: optional number`

        Number of server-executed web fetch requests.

        format: int32

      - `web_search_requests: optional number`

        Number of server-executed web search requests.

        format: int32

- `next_page: optional string`

  Opaque cursor for the next page. Omitted when there are no more results.

  pattern: ^page_[A-Za-z0-9_-]+$
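
Because `usage.list_cost.amount` is a string of up to 19 digits, it can exceed the range of a signed 64-bit integer, so it is safer to format it as text than with arithmetic. The following is a minimal sketch, assuming the currency is `USD` (two minor-unit digits). `format_usd` is a hypothetical helper, not part of the API.

```bash
# Hypothetical helper: render a minor-unit USD string such as "2500" as "$25.00".
# Assumption: the currency is USD, so the last two digits are cents.
format_usd() {
  amount=$1

  # Reject empty values, non-digits, and leading zeros, matching ^(0|[1-9]\d*)$.
  case $amount in
    '' | *[!0-9]* | 0?*)
      echo "invalid amount: $amount" >&2
      return 1
      ;;
  esac

  # Left-pad to three digits so there is always at least one dollar digit.
  while [ "${#amount}" -lt 3 ]; do
    amount="0$amount"
  done

  dollars=${amount%??}        # everything except the last two digits
  cents=${amount#"$dollars"}  # the last two digits
  printf '$%s.%s\n' "$dollars" "$cents"
}

format_usd 2500  # prints $25.00
format_usd 50    # prints $0.50
```

The helper only slices the string, so it introduces neither rounding nor overflow.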

## Example

```bash
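# Signs the request with AWS Signature Version 4.
# x-amz-security-token carries the session token for temporary AWS credentials.
curl "https://bedrock.$AWS_REGION.amazonaws.com/anthropic/v1/sessions/$SESSION_ID/threads" \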
    -H 'anthropic-version: 2026-10-21' \
    -H 'anthropic-beta: managed-agents-2026-04-01' \
    --aws-sigv4 "aws:amz:$AWS_REGION:bedrock" \
    --user "$AWS_ACCESS_KEY_ID:$AWS_SECRET_ACCESS_KEY" \
    -H "x-amz-security-token: $AWS_SESSION_TOKEN"
```
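
The request above returns a single page. One way to fetch every thread is to pass each response's `next_page` back as `page` until the field is omitted. This is a minimal sketch that reuses the same environment variables and headers. `fetch_threads_page` and `list_all_threads` are hypothetical helper names, `limit=100` is an arbitrary choice, and the `sed` extraction assumes the last `next_page` key in the body is the top-level one.

```bash
# Hypothetical helper: fetch one page; $1 is the cursor, empty for the first page.
# limit=100 is an arbitrary page size within the allowed 1 to 1000 range.
fetch_threads_page() {
  curl --fail --silent --show-error \
    "https://bedrock.$AWS_REGION.amazonaws.com/anthropic/v1/sessions/$SESSION_ID/threads?limit=100${1:+&page=$1}" \
    -H 'anthropic-version: 2026-10-21' \
    -H 'anthropic-beta: managed-agents-2026-04-01' \
    --aws-sigv4 "aws:amz:$AWS_REGION:bedrock" \
    --user "$AWS_ACCESS_KEY_ID:$AWS_SECRET_ACCESS_KEY" \
    -H "x-amz-security-token: $AWS_SESSION_TOKEN"
}

# Hypothetical helper: print every page body, following next_page forward.
list_all_threads() {
  cursor=""
  while :; do
    body=$(fetch_threads_page "$cursor") || return 1
    printf '%s\n' "$body"

    # Assumption: the last next_page key in the body is the top-level cursor.
    cursor=$(printf '%s\n' "$body" |
      sed -n 's/.*"next_page"[[:space:]]*:[[:space:]]*"\(page_[A-Za-z0-9_-]*\)".*/\1/p' |
      tail -n 1)

    # next_page is omitted when there are no more results.
    [ -n "$cursor" ] || break
  done
}
```

Run it with, for example, `list_all_threads > threads.json`. The cursor pattern allows only URL-safe characters, so the value can go into the query string without escaping.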

### Response (200)

```json
{
  "data": [
    {
      "id": "sthr_011CZkZVWa6oJjw1rgXZpnBt",
      "agent": {
        "id": "agent_011CZkYqphY8vELVzwCUpqiQ",
        "description": "A focused research subagent.",
        "mcp_servers": [],
        "model": {
          "id": "us.anthropic.claude-sonnet-5-5",
          "effort": {
            "type": "low"
          },
          "inference_geo": "inference_geo",
          "speed": "standard"
        },
        "name": "Researcher",
        "skills": [],
        "system": "You are a research subagent that gathers and summarises sources for the coordinating agent.",
        "tools": [
          {
            "configs": [],
            "default_config": {
              "enabled": true,
              "permission_policy": {
                "type": "always_ask"
              }
            },
            "type": "agent_toolset_20260401"
          }
        ],
        "type": "agent",
        "version": 1
      },
      "archived_at": null,
      "created_at": "2026-03-15T10:00:00Z",
      "parent_thread_id": null,
      "session_id": "sesn_011CZkZAtmR3yMPDzynEDxu7",
      "stats": {
        "active_seconds": 0,
        "duration_seconds": 0,
        "startup_seconds": 0
      },
      "status": "idle",
      "type": "session_thread",
      "updated_at": "2026-03-15T10:00:00Z",
      "usage": {
        "active_seconds": 0,
        "cache_creation": {
          "ephemeral_1h_input_tokens": 0,
          "ephemeral_5m_input_tokens": 0
        },
        "cache_read_input_tokens": 0,
        "input_tokens": 0,
        "list_cost": {
          "amount": "2500",
          "currency": "USD"
        },
        "output_tokens": 0,
        "server_tool_use": {
          "web_fetch_requests": 0,
          "web_search_requests": 3
        }
      }
    }
  ],
  "next_page": "page_N"
}
```
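
The `data` array is flat, but `parent_thread_id` links each child thread to the thread that spawned it, and it is null for the primary thread. The sketch below shows one way to rebuild that hierarchy. It assumes `jq` is installed; `thread_pairs`, `print_thread_tree`, and the sample IDs are hypothetical and not part of the API.

```bash
# Hypothetical helper (assumes jq is installed): read response JSON on stdin
# and print one "id parent_thread_id" pair per thread; a null parent prints as "null".
thread_pairs() {
  jq -r '.data[] | "\(.id) \(.parent_thread_id)"'
}

# Hypothetical helper: read "id parent" pairs and print an indented tree.
print_thread_tree() {
  awk '
    # Depth-first walk; n, kids, and i are local variables.
    function walk(id, indent,    n, kids, i) {
      print indent id
      n = split(children[id], kids, " ")
      for (i = 1; i <= n; i++) walk(kids[i], indent "  ")
    }
    $2 == "null" { roots[++nroots] = $1; next }  # no parent: primary thread
    { children[$2] = children[$2] " " $1 }       # record child under its parent
    END { for (r = 1; r <= nroots; r++) walk(roots[r], "") }
  '
}

# Placeholder IDs for illustration only.
printf '%s\n' 'primary null' 'child_a primary' 'child_b primary' | print_thread_tree
# primary
#   child_a
#   child_b
```

With a response saved to a file, run `thread_pairs < response.json | print_thread_tree`. A thread whose parent is missing from the input is not printed, so pass in every page of results.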