---
title: List Session Threads
url: https://platform.claude.com/docs/en/api/beta/sessions/threads/list
---

# List Session Threads

See the [Amazon Bedrock version](/docs/en/api/http/beta/bedrock/sessions/threads/list.md) of this page.

**GET** `/v1/sessions/{session_id}/threads`

Lists the threads in a session: the primary thread first, then child threads in spawn order.

## Path parameters

- `session_id: string`

  The session whose threads to list.

## Query parameters

- `limit: optional number`

  Maximum results per page. Defaults to 1000.

  format: int32, maximum: 1000

- `page: optional string`

  Opaque pagination cursor from a previous response's `next_page`. Forward-only.

- `"statuses[]": optional array of BetaManagedAgentsSessionThreadStatus`

  Return only threads that have one of these statuses.

  Repeat the parameter to give more than one status. Leave it out to return threads of every status.

  - `"running"`

  - `"idle"`

  - `"rescheduling"`

  - `"terminated"`
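
The query parameters above can be assembled as in this minimal sketch, which shows `statuses[]` repeated once per status. The `https://api.anthropic.com` host is the one used in this page's example, and the `threads_url` helper and `sesn_example` ID are hypothetical.

```python
from urllib.parse import quote, urlencode

BASE_URL = "https://api.anthropic.com"


def threads_url(session_id, statuses=(), limit=None, page=None):
    """Hypothetical helper: build the list-threads URL for one session."""
    # A list of pairs (not a dict) lets the same key appear more than once.
    params = [("statuses[]", status) for status in statuses]
    if limit is not None:
        params.append(("limit", limit))
    if page is not None:
        params.append(("page", page))
    url = f"{BASE_URL}/v1/sessions/{quote(session_id, safe='')}/threads"
    return f"{url}?{urlencode(params)}" if params else url


# "sesn_example" is a hypothetical session ID.
print(threads_url("sesn_example", ["running", "idle"], limit=50))
# https://api.anthropic.com/v1/sessions/sesn_example/threads?statuses%5B%5D=running&statuses%5B%5D=idle&limit=50
```

`urlencode` percent-encodes the brackets in `statuses[]` as `%5B%5D`. Passing no statuses leaves the parameter out, which returns threads of every status.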

## Headers

- `"anthropic-version": optional string`

  The version of the Claude API you want to use.

  Read more about [versioning and our version history](https://platform.claude.com/docs/en/api/versioning?sdk=http).

- `"anthropic-beta": optional array of AnthropicBeta`

  This endpoint is in beta: requests must send `managed-agents-2026-04-01` in this header.

  - `string`

  - `"computer-use-2024-10-22"`

  - `"computer-use-2025-01-24"`

  - `"output-128k-2025-02-19"`

  - `"mcp-client-2025-04-04"`

  - `"mcp-client-2025-11-20"`

  - `"dev-full-thinking-2025-05-14"`

  - `"interleaved-thinking-2025-05-14"`

  - `"code-execution-2025-05-22"`

  - `"context-1m-2025-08-07"`

  - `"context-management-2025-06-27"`

  - `"model-context-window-exceeded-2025-08-26"`

  - `"fast-mode-2026-02-01"`

  - `"output-300k-2026-03-24"`

  - `"user-profiles-2026-03-24"`

  - `"user-profiles-2026-08-18"`

  - `"user-profiles-2026-09-04"`

  - `"advisor-tool-2026-03-01"`

  - `"managed-agents-2026-04-01"`

  - `"dreaming-2026-04-21"`

  - `"thinking-token-count-2026-05-13"`

  - `"server-side-fallback-2026-06-01"`

  - `"server-side-fallback-2026-07-01"`

  - `"fallback-credit-2026-06-01"`

  - `"fallback-credit-2026-07-01"`

  - `"agent-memory-2026-07-22"`

  - `"mid-conversation-tool-changes-2026-07-01"`

  - `"compact-2026-01-12"`

  - `"computer-use-2025-11-24"`

  - `"mcp-tunnels-2026-06-22"`

  - `"structured-outputs-2025-11-13"`

  - `"task-budgets-2026-03-13"`

  - `"thinking-display-updates-2026-08-18"`

  - `"mid-conversation-output-config-2026-07-01"`

  - `"thinking-binding-controls-2026-08-01"`

  - `"mid-conversation-system-clear-at-2026-08-21"`

  - `"compact-2026-09-04"`

  - `"inline-tools-2026-09-15"`

  - `"mcp-client-2026-09-15"`

  - `"ce-plugins-2026-09-01"`

  - `"spend-limit-reads-2026-09-26"`

  - `"telemetry-destinations-2026-08-11"`

  - `"webhooks-2026-10-07"`

  - `"admin-user-sign-out-2026-10-08"`

  - `"message-threads-2026-08-12"`

  - `"analytics-usage-cost-2026-08-24"`

  - `"experimental-claude-tag-2026-10-21"`

  - `"admin-ip-allowlist-2026-10-22"`

  - `"ce-claude-code-managed-settings-2026-10-06"`

  - `"ce-connectors-2026-09-16"`

  - `"ce-project-tags-2026-10-09"`

  - `"efs-2026-10-01"`

  - `"google-managed-data-controls-2026-09-01"`

  - `"mcp-client-2026-11-21"`

  - `"platform-efs-attestation-2026-11-05"`

  - `"resumption-2026-10-08"`

  - `"thinking-display-titles-2026-12-01"`

  - `"user-profiles-billing-2026-10-01"`

- `"anthropic-workspace-id": optional string`

  Optional header to select the Workspace for this request. The value is a Workspace ID (for example, `wrkspc_011CZkZaBF1tNoB5wlCeusgy`).

  Only needed for credentials that can act on more than one Workspace. A credential that belongs to a specific Workspace may omit it; if sent, it must match that Workspace.
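
A minimal sketch of sending these headers and following `next_page` until the list is exhausted. The host, the `Authorization` header, and the `2026-10-21` version value match this page's example, and `next_page` is null when there are no more results. All function names are hypothetical.

```python
import json
import urllib.request
from urllib.parse import quote, urlencode

BASE_URL = "https://api.anthropic.com"


def build_headers(api_key, workspace_id=None):
    """Hypothetical helper: headers for a list-threads request."""
    headers = {
        "Authorization": f"Bearer {api_key}",
        "anthropic-version": "2026-10-21",
        "anthropic-beta": "managed-agents-2026-04-01",  # Required beta.
    }
    # Only needed for credentials that can act on more than one Workspace.
    if workspace_id:
        headers["anthropic-workspace-id"] = workspace_id
    return headers


def http_get_json(url, headers):
    """Send a GET request and decode the JSON body."""
    request = urllib.request.Request(url, headers=headers)
    with urllib.request.urlopen(request) as response:
        return json.load(response)


def iter_threads(session_id, headers, fetch=http_get_json):
    """Hypothetical helper: yield every thread, one page at a time."""
    base = f"{BASE_URL}/v1/sessions/{quote(session_id, safe='')}/threads"
    page = None
    while True:
        url = base if page is None else f"{base}?{urlencode({'page': page})}"
        body = fetch(url, headers)
        yield from body.get("data") or []  # `data` is optional.
        page = body.get("next_page")
        # `next_page` is null when there are no more results.
        if not page:
            return
```

Call it as `list(iter_threads(session_id, build_headers(api_key)))`. The cursor is passed back unchanged because it is opaque, and the loop never revisits an earlier page because it is forward-only.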

## Returns
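
The `data` array is flat, but `parent_thread_id` links each thread to the one that spawned it, and `agent.type` tells the three agent shapes apart. This sketch rebuilds the hierarchy from those fields. The helper names, label formats, and sample threads are hypothetical, and treating a thread as a root when its parent is missing (for example, after filtering by status) is an assumption.

```python
from collections import defaultdict


def agent_label(agent):
    """Hypothetical helper: a short label for each `agent` variant."""
    kind = agent["type"]
    if kind == "agent":
        return f"{agent['name']} v{agent['version']}"
    if kind == "advisor":
        return f"advisor ({agent['model']})"
    if kind == "inline":  # Inline agents have no `id` or `version`.
        return f"{agent['name']} (inline)"
    return kind


def render_tree(threads):
    """Hypothetical helper: one indented line per thread."""
    ids = {thread["id"] for thread in threads}
    children = defaultdict(list)
    for thread in threads:
        parent = thread["parent_thread_id"]
        # Assumption: a thread whose parent is not in the list is a root.
        children[parent if parent in ids else None].append(thread)

    lines = []

    def walk(parent, depth):
        for thread in children.get(parent, []):
            label = agent_label(thread["agent"])
            lines.append(f"{'  ' * depth}{thread['id']} [{thread['status']}] {label}")
            walk(thread["id"], depth + 1)

    walk(None, 0)
    return lines


# Hypothetical threads, trimmed to the fields used here.
sample = [
    {"id": "thr_a", "parent_thread_id": None, "status": "idle",
     "agent": {"type": "agent", "name": "lead", "version": 3}},
    {"id": "thr_b", "parent_thread_id": "thr_a", "status": "running",
     "agent": {"type": "inline", "name": "helper"}},
]
print("\n".join(render_tree(sample)))
# thr_a [idle] lead v3
#   thr_b [running] helper (inline)
```

Siblings keep their spawn order because they are appended in the order the response lists them.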
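
The `client_tool_results` and `server_tool_results` filters under the `web_fetch` tool's `url_sources` each take one of four forms (`all`, `none`, `only`, `except`) or null. A client-side sketch of how they read, based on the field descriptions in this section rather than on the server's implementation; the function and tool names are hypothetical.

```python
def tool_results_allowed(tool_filter, tool_name):
    """Hypothetical helper: may URLs from this tool's results be fetched?"""
    if tool_filter is None:  # Null means not set, which allows every tool.
        return True
    kind = tool_filter["type"]
    if kind == "all":
        return True
    if kind == "none":
        return False
    if kind in ("only", "except"):
        # Names are compared exactly, so the match is case-sensitive.
        named = any(ref["name"] == tool_name for ref in tool_filter["tools"])
        return named if kind == "only" else not named
    raise ValueError(f"unknown filter type: {kind}")


# "lookup_docs" is a hypothetical custom tool name.
only_docs = {"type": "only", "tools": [{"type": "tool_reference", "name": "lookup_docs"}]}
print(tool_results_allowed(only_docs, "lookup_docs"))  # True
print(tool_results_allowed(only_docs, "Lookup_Docs"))  # False
```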
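
A thread's `usage.list_cost.amount` is a string of minor currency units, and both `usage` and `list_cost` can be missing. A minimal sketch of formatting it with integer arithmetic so no float rounding is applied; the `format_list_cost` helper is hypothetical, and rejecting currencies other than `USD` is a design assumption.

```python
def format_list_cost(usage):
    """Hypothetical helper: format a thread's list cost, or return None."""
    # `usage` is null until the first idle transition; `list_cost` may be absent.
    cost = (usage or {}).get("list_cost")
    if cost is None:
        return None
    # Assumption: fail loudly rather than guess another currency's minor unit.
    if cost["currency"] != "USD":
        raise ValueError(f"unsupported currency: {cost['currency']}")
    dollars, cents = divmod(int(cost["amount"]), 100)
    return f"${dollars}.{cents:02d}"


print(format_list_cost({"list_cost": {"amount": "2500", "currency": "USD"}}))  # $25.00
print(format_list_cost({"list_cost": {"amount": "50", "currency": "USD"}}))  # $0.50
print(format_list_cost(None))  # None
```

Use this for per-thread display only. For totals and budgets, read the session's own `usage.list_cost` instead of summing thread costs.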

- `data: optional array of BetaManagedAgentsSessionThread`

  Threads in the session: the primary thread first, then child threads in spawn order.

  - `type: "session_thread"`

  - `id: string`

    Unique identifier for this thread.

  - `agent: BetaManagedAgentsSessionThreadAgent or BetaManagedAgentsAdvisor or BetaManagedAgentsInlineAgent`

    Resolved agent definition for this thread. Snapshot of the agent at thread creation time.

    - `BetaManagedAgentsSessionThreadAgent object`

      Resolved `agent` definition for a single `session_thread`. Snapshot of the agent at thread creation time. The multiagent roster is not repeated here; read it from `Session.agent`.

      - `type: "agent"`

      - `id: string`

      - `description: string or null`

      - `execution_identity: BetaManagedAgentsExecutionIdentity`

        Execution principal snapshotted from the agent at session creation. Always present; `{"type": "service_account"}` when runs carry no customer-named principal.

        - `BetaManagedAgentsAWSRoleExecutionIdentity object`

          An AWS IAM role principal as returned in API responses.

          - `type: "aws_role"`

          - `role_arn: string`

            The IAM role's ARN.

        - `BetaManagedAgentsServiceAccountExecutionIdentity object`

          The Anthropic-managed service account as returned in API responses.

          - `type: "service_account"`

      - `mcp_servers: array of BetaManagedAgentsMCPServerURLDefinition`

        - `type: "url"`

        - `name: string`

        - `url: string`

      - `model: BetaManagedAgentsModelConfig`

        Model identifier and configuration.

        - `id: BetaManagedAgentsModel`

          The model that will power your agent.

          See [models](https://docs.anthropic.com/en/docs/models-overview) for additional details and options.

          - `"claude-opus-5-6"`

            Powerful intelligence for coding, knowledge work, and long-running agents

          - `"claude-sonnet-5-6"`

            Efficient model for coding and agents

          - `"claude-fable-5-2"`

            Built for the most ambitious work in coding, enterprise workflows, and the sciences

          - `"claude-haiku-5-5"`

            Fastest model for high-volume, real-time tasks

          - `"claude-sonnet-5-5"`

            Efficient model for coding and agents

          - `"claude-opus-5-5"`

            Powerful intelligence for coding, knowledge work, and long-running agents

          - `"claude-fable-5-1"`

            Frontier intelligence for ambitious tasks across coding, scientific discovery, and enterprise workflows

          - `"claude-sonnet-5"`

            Efficient model for coding and agents

          - `"claude-fable-5"`

            Next generation of intelligence for the hardest knowledge work and coding problems

          - `"claude-opus-5"`

            Powerful intelligence for long-running agents and coding

          - `"claude-opus-4-8"`

            Powerful intelligence for long-running agents and coding

          - `"claude-opus-4-7"`

            Powerful intelligence for long-running agents and coding

          - `"claude-opus-4-6"`

            Powerful intelligence for long-running agents and coding

          - `"claude-sonnet-4-6"`

            Best combination of speed and intelligence

          - `"claude-haiku-4-5"`

          - `"claude-haiku-4-5-20251001"`

          - `"claude-opus-4-5"`

            **Deprecated**: Will reach end-of-life on January 22, 2027. Please migrate to `claude-opus-5-5`. See [model deprecations](https://docs.anthropic.com/en/docs/resources/model-deprecations) for more information.

            Powerful intelligence for long-running agents and coding

          - `"claude-opus-4-5-20251101"`

            **Deprecated**: Will reach end-of-life on January 22, 2027. Please migrate to `claude-opus-5-5`. See [model deprecations](https://docs.anthropic.com/en/docs/resources/model-deprecations) for more information.

            Powerful intelligence for long-running agents and coding

          - `string`

        - `effort: optional BetaManagedAgentsEffortLow or BetaManagedAgentsEffortMedium or BetaManagedAgentsEffortHigh or 2 more`

          How hard Claude works on each inference call. One of `low`, `medium`, `high`, `xhigh`, `max`. Always present; resolved to the per-model default at save time when not supplied.

          - `BetaManagedAgentsEffortLow object`

            Low effort. Favors latency over reasoning depth.

            - `type: "low"`

          - `BetaManagedAgentsEffortMedium object`

            Medium effort. Balances latency and reasoning depth.

            - `type: "medium"`

          - `BetaManagedAgentsEffortHigh object`

            High effort. Favors reasoning depth.

            - `type: "high"`

          - `BetaManagedAgentsEffortXHigh object`

            Extra-high effort. Not all models accept this level.

            - `type: "xhigh"`

          - `BetaManagedAgentsEffortMax object`

            Maximum effort. Favors reasoning depth over latency.

            - `type: "max"`

        - `inference_geo: optional string`

          Geographic region for model inference. When unset, requests fall back to the workspace's `default_inference_geo`.

        - `speed: optional "standard" or "fast"`

          Inference speed mode. `fast` provides significantly faster output token generation at premium pricing. Defaults to `standard`. Not all models support `fast`; invalid combinations are rejected at create time.

          - `"standard"`

          - `"fast"`

      - `name: string`

      - `skills: array of BetaManagedAgentsAnthropicSkill or BetaManagedAgentsCustomSkill`

        - `BetaManagedAgentsAnthropicSkill object`

          A resolved Anthropic-managed skill.

          - `type: "anthropic"`

          - `skill_id: string`

          - `version: string`

        - `BetaManagedAgentsCustomSkill object`

          A resolved user-created custom skill.

          - `type: "custom"`

          - `skill_id: string`

          - `version: string`

      - `system: string or null`

      - `tools: array of BetaManagedAgentsAgentToolset20260401 or BetaManagedAgentsMCPToolset or BetaManagedAgentsCustomTool`

        - `BetaManagedAgentsAgentToolset20260401 object`

          - `type: "agent_toolset_20260401"`

          - `configs: array of BetaManagedAgentsAgentToolConfig`

            - `BetaManagedAgentsBashToolConfig object`

              Configuration for the bash tool.

              - `type: "bash"`

              - `enabled: boolean`

              - `name: "bash"`

              - `permission_policy: BetaManagedAgentsAlwaysAllowPolicy or BetaManagedAgentsAlwaysAskPolicy or BetaManagedAgentsAutoPolicy`

                Permission policy for tool execution.

                - `BetaManagedAgentsAlwaysAllowPolicy object`

                  Tool calls are automatically approved without user confirmation.

                  - `type: "always_allow"`

                - `BetaManagedAgentsAlwaysAskPolicy object`

                  Tool calls require user confirmation before execution.

                  - `type: "always_ask"`

                - `BetaManagedAgentsAutoPolicy object`

                  The server decides each tool call individually, judging from the tool, its input, and the session content so far whether the call is safe to execute or high-risk. Safe calls evaluate to allow and high-risk calls evaluate to deny. A call the server cannot judge evaluates to ask, or in some cases to deny, for example when the organization is out of credits or has reached a spend limit.

                  - `type: "auto"`

            - `BetaManagedAgentsEditToolConfig object`

              Configuration for the edit tool.

              - `type: "edit"`

              - `enabled: boolean`

              - `name: "edit"`

              - `permission_policy: BetaManagedAgentsAlwaysAllowPolicy or BetaManagedAgentsAlwaysAskPolicy or BetaManagedAgentsAutoPolicy`

                Permission policy for tool execution.

                - `BetaManagedAgentsAlwaysAllowPolicy object`

                  Tool calls are automatically approved without user confirmation.

                - `BetaManagedAgentsAlwaysAskPolicy object`

                  Tool calls require user confirmation before execution.

                - `BetaManagedAgentsAutoPolicy object`

                  The server decides each tool call individually, judging from the tool, its input, and the session content so far whether the call is safe to execute or high-risk. Safe calls evaluate to allow and high-risk calls evaluate to deny. A call the server cannot judge evaluates to ask, or in some cases to deny, for example when the organization is out of credits or has reached a spend limit.

            - `BetaManagedAgentsReadToolConfig object`

              Configuration for the read tool.

              - `type: "read"`

              - `enabled: boolean`

              - `name: "read"`

              - `permission_policy: BetaManagedAgentsAlwaysAllowPolicy or BetaManagedAgentsAlwaysAskPolicy or BetaManagedAgentsAutoPolicy`

                Permission policy for tool execution.

                - `BetaManagedAgentsAlwaysAllowPolicy object`

                  Tool calls are automatically approved without user confirmation.

                - `BetaManagedAgentsAlwaysAskPolicy object`

                  Tool calls require user confirmation before execution.

                - `BetaManagedAgentsAutoPolicy object`

                  The server decides each tool call individually, judging from the tool, its input, and the session content so far whether the call is safe to execute or high-risk. Safe calls evaluate to allow and high-risk calls evaluate to deny. A call the server cannot judge evaluates to ask, or in some cases to deny, for example when the organization is out of credits or has reached a spend limit.

            - `BetaManagedAgentsWriteToolConfig object`

              Configuration for the write tool.

              - `type: "write"`

              - `enabled: boolean`

              - `name: "write"`

              - `permission_policy: BetaManagedAgentsAlwaysAllowPolicy or BetaManagedAgentsAlwaysAskPolicy or BetaManagedAgentsAutoPolicy`

                Permission policy for tool execution.

                - `BetaManagedAgentsAlwaysAllowPolicy object`

                  Tool calls are automatically approved without user confirmation.

                - `BetaManagedAgentsAlwaysAskPolicy object`

                  Tool calls require user confirmation before execution.

                - `BetaManagedAgentsAutoPolicy object`

                  The server decides each tool call individually, judging from the tool, its input, and the session content so far whether the call is safe to execute or high-risk. Safe calls evaluate to allow and high-risk calls evaluate to deny. A call the server cannot judge evaluates to ask, or in some cases to deny, for example when the organization is out of credits or has reached a spend limit.

            - `BetaManagedAgentsGlobToolConfig object`

              Configuration for the glob tool.

              - `type: "glob"`

              - `enabled: boolean`

              - `name: "glob"`

              - `permission_policy: BetaManagedAgentsAlwaysAllowPolicy or BetaManagedAgentsAlwaysAskPolicy or BetaManagedAgentsAutoPolicy`

                Permission policy for tool execution.

                - `BetaManagedAgentsAlwaysAllowPolicy object`

                  Tool calls are automatically approved without user confirmation.

                - `BetaManagedAgentsAlwaysAskPolicy object`

                  Tool calls require user confirmation before execution.

                - `BetaManagedAgentsAutoPolicy object`

                  The server decides each tool call individually, judging from the tool, its input, and the session content so far whether the call is safe to execute or high-risk. Safe calls evaluate to allow and high-risk calls evaluate to deny. A call the server cannot judge evaluates to ask, or in some cases to deny, for example when the organization is out of credits or has reached a spend limit.

            - `BetaManagedAgentsGrepToolConfig object`

              Configuration for the grep tool.

              - `type: "grep"`

              - `enabled: boolean`

              - `name: "grep"`

              - `permission_policy: BetaManagedAgentsAlwaysAllowPolicy or BetaManagedAgentsAlwaysAskPolicy or BetaManagedAgentsAutoPolicy`

                Permission policy for tool execution.

                - `BetaManagedAgentsAlwaysAllowPolicy object`

                  Tool calls are automatically approved without user confirmation.

                - `BetaManagedAgentsAlwaysAskPolicy object`

                  Tool calls require user confirmation before execution.

                - `BetaManagedAgentsAutoPolicy object`

                  The server decides each tool call individually, judging from the tool, its input, and the session content so far whether the call is safe to execute or high-risk. Safe calls evaluate to allow and high-risk calls evaluate to deny. A call the server cannot judge evaluates to ask, or in some cases to deny, for example when the organization is out of credits or has reached a spend limit.

            - `BetaManagedAgentsWebFetchToolConfig object`

              Configuration for the `web_fetch` tool.

              - `type: "web_fetch"`

              - `enabled: boolean`

              - `name: "web_fetch"`

              - `permission_policy: BetaManagedAgentsAlwaysAllowPolicy or BetaManagedAgentsAlwaysAskPolicy or BetaManagedAgentsAutoPolicy`

                Permission policy for tool execution.

                - `BetaManagedAgentsAlwaysAllowPolicy object`

                  Tool calls are automatically approved without user confirmation.

                - `BetaManagedAgentsAlwaysAskPolicy object`

                  Tool calls require user confirmation before execution.

                - `BetaManagedAgentsAutoPolicy object`

                  The server decides each tool call individually, judging from the tool, its input, and the session content so far whether the call is safe to execute or high-risk. Safe calls evaluate to allow and high-risk calls evaluate to deny. A call the server cannot judge evaluates to ask, or in some cases to deny, for example when the organization is out of credits or has reached a spend limit.

              - `url_sources: BetaManagedAgentsWebFetchURLSources or null`

                Which sources contribute URLs the tool may fetch, always in the object form. Null when not set, which allows every source.

                - `client_tool_results: BetaManagedAgentsWebFetchURLSourceToolFilter or null`

                  Which custom tools' results contribute URLs that may be fetched. Null when not set, which allows every custom tool's results.

                  - `BetaManagedAgentsWebFetchURLSourceAll object`

                    Every URL from this source may be fetched. This is the default.

                    - `type: "all"`

                  - `BetaManagedAgentsWebFetchURLSourceNone object`

                    This source contributes no URLs that may be fetched.

                    - `type: "none"`

                  - `BetaManagedAgentsWebFetchURLSourceOnly object`

                    Only the named tools' results contribute URLs that may be fetched.

                    - `type: "only"`

                    - `tools: array of BetaManagedAgentsWebFetchURLSourceToolReference`

                      The tools whose results contribute. Between 1 and 128 entries, each with a different name. An empty list is rejected; use `"none"` to allow no tool's results.

                      - `type: "tool_reference"`

                        Must be `"tool_reference"`.

                      - `name: string`

                        Name of the tool. Compared exactly, so the match is case-sensitive.

                        minLength: 1, maxLength: 128

                  - `BetaManagedAgentsWebFetchURLSourceExcept object`

                    Every tool's results contribute URLs that may be fetched, except the named tools' results.

                    - `type: "except"`

                    - `tools: array of BetaManagedAgentsWebFetchURLSourceToolReference`

                      The tools whose results do not contribute. Between 1 and 128 entries, each with a different name. An empty list is rejected; use `"all"` to allow every tool's results.

                      - `type: "tool_reference"`

                        Must be `"tool_reference"`.

                      - `name: string`

                        Name of the tool. Compared exactly, so the match is case-sensitive.

                        minLength: 1, maxLength: 128

                - `server_tool_results: BetaManagedAgentsWebFetchURLSourceToolFilter or null`

                  Which of the `web_search` and `web_fetch` tools' results contribute URLs that may be fetched. Null when not set, which allows both.

                - `user_input: BetaManagedAgentsWebFetchURLSourceUserInput or null`

                  Whether URLs in the text of user messages may be fetched. Null when not set, which allows them.

                  - `BetaManagedAgentsWebFetchURLSourceAll object`

                    Every URL from this source may be fetched. This is the default.

                  - `BetaManagedAgentsWebFetchURLSourceNone object`

                    This source contributes no URLs that may be fetched.

              - `allowed_domains: optional array of string`

              - `blocked_domains: optional array of string`

              - `max_content_tokens: optional number or null`

                format: int32

            - `BetaManagedAgentsWebSearchToolConfig object`

              Configuration for the `web_search` tool.

              - `type: "web_search"`

              - `enabled: boolean`

              - `name: "web_search"`

              - `permission_policy: BetaManagedAgentsAlwaysAllowPolicy or BetaManagedAgentsAlwaysAskPolicy or BetaManagedAgentsAutoPolicy`

                Permission policy for tool execution.

                - `BetaManagedAgentsAlwaysAllowPolicy object`

                  Tool calls are automatically approved without user confirmation.

                - `BetaManagedAgentsAlwaysAskPolicy object`

                  Tool calls require user confirmation before execution.

                - `BetaManagedAgentsAutoPolicy object`

                  The server decides each tool call individually, judging from the tool, its input, and the session content so far whether the call is safe to execute or high-risk. Safe calls evaluate to allow and high-risk calls evaluate to deny. A call the server cannot judge evaluates to ask, or in some cases to deny, for example when the organization is out of credits or has reached a spend limit.

              - `allowed_domains: optional array of string`

              - `blocked_domains: optional array of string`

              - `user_location: optional BetaManagedAgentsUserLocation or null`

                Approximate user location for search result localization.

                - `type: "approximate"`

                  Location precision. Only "approximate" is supported.

                - `city: optional string or null`

                  City name.

                  minLength: 1, maxLength: 255

                - `country: optional string or null`

                  Two-letter ISO 3166-1 country code, uppercase.

                  pattern: `^[A-Z]{2}$`

                - `region: optional string or null`

                  Region or state name.

                  minLength: 1, maxLength: 255

                - `timezone: optional string or null`

                  IANA timezone identifier, e.g. "America/Los_Angeles".

                  minLength: 1, maxLength: 255

          - `default_config: BetaManagedAgentsAgentToolsetDefaultConfig`

            Resolved default configuration for agent tools.

            - `enabled: boolean`

            - `permission_policy: BetaManagedAgentsAlwaysAllowPolicy or BetaManagedAgentsAlwaysAskPolicy or BetaManagedAgentsAutoPolicy`

              Permission policy for tool execution.

              - `BetaManagedAgentsAlwaysAllowPolicy object`

                Tool calls are automatically approved without user confirmation.

              - `BetaManagedAgentsAlwaysAskPolicy object`

                Tool calls require user confirmation before execution.

              - `BetaManagedAgentsAutoPolicy object`

                The server decides each tool call individually, judging from the tool, its input, and the session content so far whether the call is safe to execute or high-risk. Safe calls evaluate to allow and high-risk calls evaluate to deny. A call the server cannot judge evaluates to ask, or in some cases to deny, for example when the organization is out of credits or has reached a spend limit.

        - `BetaManagedAgentsMCPToolset object`

          - `type: "mcp_toolset"`

          - `configs: array of BetaManagedAgentsMCPToolConfig`

            - `enabled: boolean`

            - `name: string`

            - `permission_policy: BetaManagedAgentsAlwaysAllowPolicy or BetaManagedAgentsAlwaysAskPolicy or BetaManagedAgentsAutoPolicy`

              Permission policy for tool execution.

              - `BetaManagedAgentsAlwaysAllowPolicy object`

                Tool calls are automatically approved without user confirmation.

              - `BetaManagedAgentsAlwaysAskPolicy object`

                Tool calls require user confirmation before execution.

              - `BetaManagedAgentsAutoPolicy object`

                The server decides each tool call individually, judging from the tool, its input, and the session content so far whether the call is safe to execute or high-risk. Safe calls evaluate to allow and high-risk calls evaluate to deny. A call the server cannot judge evaluates to ask, or in some cases to deny, for example when the organization is out of credits or has reached a spend limit.

          - `default_config: BetaManagedAgentsMCPToolsetDefaultConfig`

            Resolved default configuration for all tools from an MCP server.

            - `enabled: boolean`

            - `permission_policy: BetaManagedAgentsAlwaysAllowPolicy or BetaManagedAgentsAlwaysAskPolicy or BetaManagedAgentsAutoPolicy`

              Permission policy for tool execution.

              - `BetaManagedAgentsAlwaysAllowPolicy object`

                Tool calls are automatically approved without user confirmation.

              - `BetaManagedAgentsAlwaysAskPolicy object`

                Tool calls require user confirmation before execution.

              - `BetaManagedAgentsAutoPolicy object`

                The server decides each tool call individually, judging from the tool, its input, and the session content so far whether the call is safe to execute or high-risk. Safe calls evaluate to allow and high-risk calls evaluate to deny. A call the server cannot judge evaluates to ask, or in some cases to deny, for example when the organization is out of credits or has reached a spend limit.

          - `mcp_server_name: string`

        - `BetaManagedAgentsCustomTool object`

          A custom tool as returned in API responses.

          - `type: "custom"`

          - `description: string`

          - `input_schema: BetaManagedAgentsCustomToolInputSchema`

            JSON Schema for custom tool input parameters.

            - `type: "object"`

            - `properties: optional map[unknown] or null`

            - `required: optional array of string or null`

          - `name: string`

          - `permission_policy: optional BetaManagedAgentsAlwaysAllowPolicy or BetaManagedAgentsAlwaysAskPolicy or BetaManagedAgentsAutoPolicy`

            Permission policy for this tool. May be absent when none was set, which is equivalent to `always_allow`.

            - `BetaManagedAgentsAlwaysAllowPolicy object`

              Tool calls are automatically approved without user confirmation.

            - `BetaManagedAgentsAlwaysAskPolicy object`

              Tool calls require user confirmation before execution.

            - `BetaManagedAgentsAutoPolicy object`

              The server decides each tool call individually, judging from the tool, its input, and the session content so far whether the call is safe to execute or high-risk. Safe calls evaluate to allow and high-risk calls evaluate to deny. A call the server cannot judge evaluates to ask, or in some cases to deny, for example when the organization is out of credits or has reached a spend limit.

      - `version: number`

        format: int32

    - `BetaManagedAgentsAdvisor object`

      Platform advisor roster entry: a model the session's primary thread may consult mid-turn.

      - `type: "advisor"`

      - `model: string`

        The advisor model ID.

    - `BetaManagedAgentsInlineAgent object`

      An agent that has no Agent resource, and so no `id` or `version`. It is defined inline, in a workflow run's plan or when a session thread is spawned, and is not saved.

      - `type: "inline"`

      - `description: string or null`

      - `execution_identity: BetaManagedAgentsExecutionIdentity`

        The session's execution principal.

      - `mcp_servers: array of BetaManagedAgentsMCPServerURLDefinition`

        - `type: "url"`

        - `name: string`

        - `url: string`

      - `model: BetaManagedAgentsModelConfig`

        Model identifier and configuration.

      - `name: string`

        The name given in the agent's definition, or one assigned by the server.

      - `skills: array of BetaManagedAgentsAnthropicSkill or BetaManagedAgentsCustomSkill`

        - `BetaManagedAgentsAnthropicSkill object`

          A resolved Anthropic-managed skill.

        - `BetaManagedAgentsCustomSkill object`

          A resolved user-created custom skill.

      - `system: string or null`

      - `tools: array of BetaManagedAgentsAgentToolset20260401 or BetaManagedAgentsMCPToolset or BetaManagedAgentsCustomTool`

        - `BetaManagedAgentsAgentToolset20260401 object`

        - `BetaManagedAgentsMCPToolset object`

        - `BetaManagedAgentsCustomTool object`

          A custom tool as returned in API responses.

  - `archived_at: string or null`

    When the thread was archived. Null if not archived.

    format: date-time

  - `created_at: string`

    When the thread was created.

    format: date-time

  - `parent_thread_id: string or null`

    Parent thread that spawned this thread. Null for the primary thread.

  - `session_id: string`

    The session this thread belongs to.

  - `stats: BetaManagedAgentsSessionThreadStats or null`

    Timing statistics for this thread. Null until the thread's first status transition.

    - `active_seconds: optional number`

      Cumulative time in seconds the thread spent actively running. Excludes idle time.

      format: double

    - `duration_seconds: optional number`

      Elapsed time in seconds since thread creation. For archived threads, frozen at the final update.

      format: double

    - `startup_seconds: optional number`

      Time in seconds for the thread to begin running. Zero for child threads, which start immediately.

      format: double

  - `status: BetaManagedAgentsSessionThreadStatus`

    Current execution status of the thread.

    - `"running"`

    - `"idle"`

    - `"rescheduling"`

    - `"terminated"`

  - `updated_at: string`

    When the thread was last updated.

    format: date-time

  - `usage: BetaManagedAgentsSessionThreadUsage or null`

    Cumulative token usage for this thread. Null until the thread's first idle transition.

    - `active_seconds: optional number`

      Cumulative time in seconds this thread spent in the `running` status. Equal to `stats.active_seconds`; repeated here so that a thread's usage carries every quantity its cost is priced on.

      format: double

    - `cache_creation: optional BetaManagedAgentsCacheCreationUsage`

      Tokens used to create prompt cache entries, broken down by cache TTL.

      - `ephemeral_1h_input_tokens: optional number`

        Tokens used to create 1-hour ephemeral cache entries.

        format: int64

      - `ephemeral_5m_input_tokens: optional number`

        Tokens used to create 5-minute ephemeral cache entries.

        format: int64

    - `cache_read_input_tokens: optional number`

      Total tokens read from the prompt cache.

      format: int64

    - `input_tokens: optional number`

      Total input tokens consumed across all turns.

      format: int64

    - `list_cost: optional BetaMonetaryAmount or null`

      Cumulative list cost of this thread across all turns, priced at public list rates. Absent until cost tracking is available for the thread. Per-thread costs do not sum exactly to the session's aggregate `usage.list_cost`, because each figure is rounded to the nearest cent independently and the session figure also includes session runtime. The session figure is authoritative and is the one a budget is enforced against.

      - `amount: string`

        Amount in minor units of the currency, as an integer decimal string with no leading zeros: "2500" is $25.00 and "50" is fifty cents. Sent as a string rather than a number so that no floating-point rounding is ever applied.

        maxLength: 19, pattern: ^(0|[1-9]\d*)$

      - `currency: BetaCurrency`

        Uppercase ISO 4217 currency code. Only `USD` is currently supported; the accepted set is closed and grows only when a new currency is priced.

    - `output_tokens: optional number`

      Total output tokens generated across all turns.

      format: int64

    - `server_tool_use: optional BetaManagedAgentsServerToolUsage or null`

      Cumulative server-executed tool usage across all turns of this thread. Absent until server-tool tracking is available for the thread.

      - `web_fetch_requests: optional number`

        Number of server-executed web fetch requests.

        format: int32

      - `web_search_requests: optional number`

        Number of server-executed web search requests.

        format: int32

  - `workflow_run_id: string or null`

    Identifier of the workflow run that created the thread, or `null` if the thread was not created by a workflow run.

- `next_page: optional string or null`

  Opaque cursor for the next page. Null when there are no more results.
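
Because `usage.list_cost.amount` is a string of minor units, it can be displayed without converting it to a number. This is a minimal sketch, assuming `currency` is `USD` (two decimal places); `format_usd` is a hypothetical helper, not part of the API.

```bash
# Hypothetical helper: render a USD minor-unit string (cents) as dollars.
# Assumes the currency is USD, which has two decimal places.
format_usd() {
  local amount="$1" dollars cents

  # Reject empty input, non-digits, and leading zeros, as the field's pattern does.
  case "$amount" in
    '' | *[!0-9]* | 0?*)
      echo "invalid amount: $amount" >&2
      return 1
      ;;
  esac

  # Left-pad to at least three digits so there is always a dollars part.
  while [ "${#amount}" -lt 3 ]; do
    amount="0$amount"
  done

  dollars="${amount%??}"        # everything except the last two digits
  cents="${amount#"$dollars"}"  # the last two digits
  printf '$%s.%s\n' "$dollars" "$cents"
}

format_usd 2500  # prints $25.00
format_usd 50    # prints $0.50
```

String slicing also avoids overflow: a 19-digit `amount` can exceed the range of a signed 64-bit integer.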

## Example

```bash
# Requires SESSION_ID and ANTHROPIC_API_KEY to be set in the environment.
curl "https://api.anthropic.com/v1/sessions/$SESSION_ID/threads" \
    -H 'anthropic-version: 2026-10-21' \
    -H 'anthropic-beta: managed-agents-2026-04-01' \
    -H "Authorization: Bearer $ANTHROPIC_API_KEY"
```
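
To return only threads with certain statuses, repeat the `statuses[]` query parameter once per status. This is a minimal sketch: `list_threads_by_status` is a hypothetical wrapper, the page size of 100 is arbitrary, and the brackets are sent in percent-encoded form (`%5B%5D`).

```bash
# Hypothetical wrapper: list_threads_by_status SESSION_ID [STATUS...]
list_threads_by_status() {
  local session_id="$1" query="limit=100" thread_status  # 100 is an arbitrary page size
  shift

  # Append one statuses[] parameter per status. The brackets are percent-encoded
  # so curl does not read them as a URL glob.
  for thread_status in "$@"; do
    query="$query&statuses%5B%5D=$thread_status"
  done

  curl "https://api.anthropic.com/v1/sessions/$session_id/threads?$query" \
      -H 'anthropic-version: 2026-10-21' \
      -H 'anthropic-beta: managed-agents-2026-04-01' \
      -H "Authorization: Bearer $ANTHROPIC_API_KEY"
}
```

For example, `list_threads_by_status "$SESSION_ID" running idle` requests running and idle threads, while passing no status requests threads of every status.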

### Response (200)

```json
{
  "data": [
    {
      "id": "sthr_011CZkZVWa6oJjw1rgXZpnBt",
      "agent": {
        "id": "agent_011CZkYqphY8vELVzwCUpqiQ",
        "description": "A focused research subagent.",
        "execution_identity": {
          "type": "service_account"
        },
        "mcp_servers": [],
        "model": {
          "id": "claude-opus-5-5",
          "effort": {
            "type": "low"
          },
          "inference_geo": "inference_geo",
          "speed": "standard"
        },
        "name": "Researcher",
        "skills": [],
        "system": "You are a research subagent that gathers and summarises sources for the coordinating agent.",
        "tools": [
          {
            "configs": [],
            "default_config": {
              "enabled": true,
              "permission_policy": {
                "type": "always_ask"
              }
            },
            "type": "agent_toolset_20260401"
          }
        ],
        "type": "agent",
        "version": 1
      },
      "archived_at": null,
      "created_at": "2026-03-15T10:00:00Z",
      "parent_thread_id": null,
      "session_id": "sesn_011CZkZAtmR3yMPDzynEDxu7",
      "stats": {
        "active_seconds": 0,
        "duration_seconds": 0,
        "startup_seconds": 0
      },
      "status": "idle",
      "type": "session_thread",
      "updated_at": "2026-03-15T10:00:00Z",
      "usage": {
        "active_seconds": 0,
        "cache_creation": {
          "ephemeral_1h_input_tokens": 0,
          "ephemeral_5m_input_tokens": 0
        },
        "cache_read_input_tokens": 0,
        "input_tokens": 0,
        "list_cost": {
          "amount": "2500",
          "currency": "USD"
        },
        "output_tokens": 0,
        "server_tool_use": {
          "web_fetch_requests": 0,
          "web_search_requests": 3
        }
      },
      "workflow_run_id": null
    }
  ],
  "next_page": "page_MjAyNS0wNS0xNFQwMDowMDowMFo="
}
```
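
A non-null `next_page`, as in this response, means more results remain. One way to walk every page is to pass the cursor back as `page` until it is null. This is a minimal sketch, assuming `jq` is installed; `list_all_thread_ids` is a hypothetical helper and does no retrying.

```bash
# Hypothetical helper: print the ID of every thread in a session, one per line.
# Assumes jq is installed.
list_all_thread_ids() {
  local session_id="$1" cursor="" body

  while :; do
    # --get moves the encoded page parameter into the query string.
    # The parameter is left out on the first request, when there is no cursor yet.
    body=$(curl --silent --show-error --fail --get \
        "https://api.anthropic.com/v1/sessions/$session_id/threads" \
        ${cursor:+--data-urlencode "page=$cursor"} \
        -H 'anthropic-version: 2026-10-21' \
        -H 'anthropic-beta: managed-agents-2026-04-01' \
        -H "Authorization: Bearer $ANTHROPIC_API_KEY") || return 1

    printf '%s\n' "$body" | jq -r '.data[].id'

    # A null or missing next_page yields an empty string, which ends the loop.
    cursor=$(printf '%s\n' "$body" | jq -r '.next_page // empty')
    [ -n "$cursor" ] || break
  done
}
```

Call it as `list_all_thread_ids "$SESSION_ID"`. The cursor is opaque and can contain characters such as `=`, so the sketch URL-encodes it and never parses it.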

## Example (Claude Platform on AWS)

```bash
# Requires curl 7.75.0 or later for --aws-sigv4.
curl "https://aws-external-anthropic.${AWS_REGION}.api.aws/v1/sessions/$SESSION_ID/threads" \
    -H 'anthropic-version: 2026-10-21' \
    -H 'anthropic-beta: managed-agents-2026-04-01' \
    --aws-sigv4 "aws:amz:${AWS_REGION}:aws-external-anthropic" \
    --user "$AWS_ACCESS_KEY_ID:$AWS_SECRET_ACCESS_KEY" \
    -H "x-amz-security-token: $AWS_SESSION_TOKEN" \
    -H "anthropic-workspace-id: $ANTHROPIC_AWS_WORKSPACE_ID"
```

## Example (Google Cloud, Anthropic managed)

```bash
# Requires the gcloud CLI with Application Default Credentials configured.
curl "https://claude.googleapis.com/v1/projects/$ANTHROPIC_GOOGLE_CLOUD_PROJECT/locations/global/workspaces/$ANTHROPIC_GOOGLE_CLOUD_WORKSPACE_ID/invoke/v1/sessions/$SESSION_ID/threads" \
    -H 'anthropic-version: 2026-10-21' \
    -H 'anthropic-beta: managed-agents-2026-04-01' \
    -H "Authorization: Bearer $(gcloud auth application-default print-access-token)"
```
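
If the inline `gcloud` command fails, the shell substitutes an empty string and curl still sends the request without a token. This minimal sketch fetches the token first and stops on failure; `list_threads_gcp` is a hypothetical wrapper around the same request.

```bash
# Hypothetical wrapper: list_threads_gcp SESSION_ID
list_threads_gcp() {
  local token base

  # Fetch a token for this call and stop before sending anything if gcloud fails.
  token=$(gcloud auth application-default print-access-token) || return 1

  base="https://claude.googleapis.com/v1/projects/$ANTHROPIC_GOOGLE_CLOUD_PROJECT"
  base="$base/locations/global/workspaces/$ANTHROPIC_GOOGLE_CLOUD_WORKSPACE_ID/invoke"

  curl "$base/v1/sessions/$1/threads" \
      -H 'anthropic-version: 2026-10-21' \
      -H 'anthropic-beta: managed-agents-2026-04-01' \
      -H "Authorization: Bearer $token"
}
```

Call it as `list_threads_gcp "$SESSION_ID"`. Google Cloud access tokens are short-lived, so the sketch requests one per call instead of caching it.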