---
title: List Sessions (Amazon Bedrock)
url: https://platform.claude.com/docs/en/api/beta/bedrock/sessions/list
---

# List Sessions (Amazon Bedrock)

**GET** `/anthropic/v1/sessions`

Returns a paginated list of sessions, optionally filtered by the query parameters.

## Query parameters

- `agent_id: optional string`

  Return only sessions created with this agent ID.

- `agent_version: optional number`

  Filter by agent version. Only applies when `agent_id` is also set.

  format: int32

- `"created_at[gt]": optional string`

  Return sessions created after this time (exclusive).

  format: date-time

- `"created_at[gte]": optional string`

  Return sessions created at or after this time (inclusive).

  format: date-time

- `"created_at[lt]": optional string`

  Return sessions created before this time (exclusive).

  format: date-time

- `"created_at[lte]": optional string`

  Return sessions created at or before this time (inclusive).

  format: date-time

- `created_by_me: optional boolean`

  When true, returns only sessions that the caller created. Default: false.

- `include_archived: optional boolean`

  When true, includes archived sessions. Default: false (exclude archived).

- `limit: optional number`

  Maximum results per page. Default 100, maximum 100.

  format: int32, maximum: 100

- `memory_store_id: optional string`

  Return only sessions whose resources contain a `memory_store` with this memory store ID.

- `order: optional "asc" or "desc"`

  Sort direction for results, which are ordered by `created_at`. Default: `desc` (newest first).

  - `"asc"`

  - `"desc"`

- `page: optional string`

  Opaque pagination cursor: the `next_page` or `prev_page` value from a previous response.

- `"statuses[]": optional array of "rescheduling" or "running" or "idle" or "terminated"`

  Filter by session status. Repeat the parameter to match any of multiple statuses.

  - `"rescheduling"`

    A transient error occurred and is being retried automatically.

  - `"running"`

    Agent is actively executing.

  - `"idle"`

    Agent is waiting for input, including user messages or tool confirmations. Sessions start in idle.

  - `"terminated"`

    Session has ended, either because it completed or because of an error.
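
Several parameter names contain square brackets, and `statuses[]` is repeated once per value. The following is a minimal sketch of building such a query string. The helpers `encode` and `build_query` are hypothetical, the filter values are illustrative, and it assumes the endpoint accepts percent-encoded brackets in parameter names.

```bash
# Hypothetical helper: percent-encode the reserved characters that appear in
# these parameter names and timestamps. Not a general-purpose URL encoder.
encode() {
  printf '%s' "$1" | sed -e 's/%/%25/g' -e 's/\[/%5B/g' -e 's/\]/%5D/g' \
    -e 's/:/%3A/g' -e 's/+/%2B/g'
}

# Hypothetical helper: join name/value argument pairs into a query string.
build_query() {
  joined=""
  while [ "$#" -ge 2 ]; do
    joined="${joined:+$joined&}$(encode "$1")=$(encode "$2")"
    shift 2
  done
  printf '%s\n' "$joined"
}

# Illustrative filter: running or idle sessions created in March 2026.
# Assumption: the server decodes %5B and %5D back to [ and ].
query=$(build_query \
  'created_at[gte]' '2026-03-01T00:00:00Z' \
  'created_at[lt]' '2026-04-01T00:00:00Z' \
  'statuses[]' running \
  'statuses[]' idle \
  limit 50)
echo "$query"
```

Append the result to the request URL after `?`. Pairing `gte` with `lt` gives a half-open range, so adjacent time windows do not overlap. Encoding the brackets also keeps curl from reading them as URL glob patterns.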

## Headers

- `"anthropic-version": optional string`

  The version of the Claude API you want to use.

  Read more about [versioning and our version history](https://platform.claude.com/docs/en/api/versioning?sdk=http).

- `"anthropic-beta": optional array of AnthropicBeta`

  This endpoint is in beta: requests must send `managed-agents-2026-04-01` in this header.

  - `string`

  - `"computer-use-2024-10-22"`

  - `"computer-use-2025-01-24"`

  - `"output-128k-2025-02-19"`

  - `"mcp-client-2025-04-04"`

  - `"mcp-client-2025-11-20"`

  - `"dev-full-thinking-2025-05-14"`

  - `"interleaved-thinking-2025-05-14"`

  - `"code-execution-2025-05-22"`

  - `"context-1m-2025-08-07"`

  - `"context-management-2025-06-27"`

  - `"model-context-window-exceeded-2025-08-26"`

  - `"fast-mode-2026-02-01"`

  - `"output-300k-2026-03-24"`

  - `"user-profiles-2026-03-24"`

  - `"user-profiles-2026-08-18"`

  - `"user-profiles-2026-09-04"`

  - `"advisor-tool-2026-03-01"`

  - `"managed-agents-2026-04-01"`

  - `"dreaming-2026-04-21"`

  - `"thinking-token-count-2026-05-13"`

  - `"server-side-fallback-2026-06-01"`

  - `"server-side-fallback-2026-07-01"`

  - `"fallback-credit-2026-06-01"`

  - `"fallback-credit-2026-07-01"`

  - `"agent-memory-2026-07-22"`

  - `"mid-conversation-tool-changes-2026-07-01"`

  - `"compact-2026-01-12"`

  - `"computer-use-2025-11-24"`

  - `"mcp-tunnels-2026-06-22"`

  - `"structured-outputs-2025-11-13"`

  - `"task-budgets-2026-03-13"`

  - `"thinking-display-updates-2026-08-18"`

  - `"mid-conversation-output-config-2026-07-01"`

  - `"thinking-binding-controls-2026-08-01"`

  - `"mid-conversation-system-clear-at-2026-08-21"`

  - `"compact-2026-09-04"`

  - `"inline-tools-2026-09-15"`

  - `"mcp-client-2026-09-15"`

  - `"ce-plugins-2026-09-01"`

  - `"spend-limit-reads-2026-09-26"`

  - `"telemetry-destinations-2026-08-11"`

  - `"webhooks-2026-10-07"`

  - `"admin-user-sign-out-2026-10-08"`

  - `"message-threads-2026-08-12"`

  - `"analytics-usage-cost-2026-08-24"`

  - `"experimental-claude-tag-2026-10-21"`

  - `"admin-ip-allowlist-2026-10-22"`

  - `"ce-claude-code-managed-settings-2026-10-06"`

  - `"ce-connectors-2026-09-16"`

  - `"ce-project-tags-2026-10-09"`

  - `"efs-2026-10-01"`

  - `"google-managed-data-controls-2026-09-01"`

  - `"mcp-client-2026-11-21"`

  - `"platform-efs-attestation-2026-11-05"`

  - `"resumption-2026-10-08"`

  - `"thinking-display-titles-2026-12-01"`

  - `"user-profiles-billing-2026-10-01"`
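
Because `managed-agents-2026-04-01` must be sent with every request, any other beta is sent in addition to it. Here is a minimal sketch of building the header, with multiple values joined with commas in a single header. The helper `beta_header` is hypothetical, and the extra beta name `feature1` is only a placeholder.

```bash
# Hypothetical helper: print an anthropic-beta header that always includes
# the required beta, followed by any extra betas passed as arguments.
# Multiple betas are comma-separated in one header.
beta_header() {
  value="managed-agents-2026-04-01"
  for beta in "$@"; do
    case ",$value," in
      *",$beta,"*) ;;              # already present, skip the duplicate
      *) value="$value,$beta" ;;
    esac
  done
  printf 'anthropic-beta: %s\n' "$value"
}

beta_header feature1
# anthropic-beta: managed-agents-2026-04-01,feature1
```

The output can be passed to curl as `-H "$(beta_header)"`.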

## Returns

- `data: array of BetaManagedAgentsBedrockSessionListItem`

  List of sessions.

  - `type: "session"`

  - `id: string`

    Unique identifier of the session.

    maxLength: 64, pattern: ^sesn_(local_)?01[1-9A-HJ-NP-Za-km-z]{22,}$

  - `agent: BetaManagedAgentsBedrockSessionListItemAgent`

    The ID and version of the agent the session was created from. Retrieve the session to read its copy of the agent.

    - `id: string`

      Unique identifier of the agent.

    - `version: number`

      Version of the agent the session was created from.

      format: int32

  - `archived_at: string or null`

    When the session was archived. Null if not archived.

    format: date-time

  - `created_at: string`

    When the session was created.

    format: date-time

  - `created_by_me: boolean`

    True if the caller making this list request created the session; otherwise false.

  - `resource_arn: string or null`

    ARN of the session itself, not of an IAM role. It never changes. Null for a session that was created without one.

    maxLength: 512

  - `resources: array of BetaManagedAgentsBedrockSessionListItemResource`

    The session's memory store resources, each represented by its type tag and two IDs. List responses omit every other kind of resource, so a session with no memory store resources has an empty list here. Retrieve the session to read every resource in full.

    - `BetaManagedAgentsBedrockSessionListItemMemoryStoreResource object`

      A memory store attached to a `session`, as returned in a session list on Amazon Bedrock: only the type tag and the two IDs. Retrieve the session to read the resource's other fields.

      - `type: "memory_store"`

      - `id: string`

        Unique identifier of the resource.

        pattern: ^sesrsc_(local_)?01[1-9A-HJ-NP-Za-km-z]{22}$

      - `memory_store_id: string`

        ID of the attached memory store (`memstore_...`).

  - `status: "rescheduling" or "running" or "idle" or "terminated"`

    Current status of the session.

    - `"rescheduling"`

      A transient error occurred and is being retried automatically.

    - `"running"`

      Agent is actively executing.

    - `"idle"`

      Agent is waiting for input, including user messages or tool confirmations. Sessions start in idle.

    - `"terminated"`

      Session has ended, either because it completed or because of an error.

  - `title: string or null`

    Human-readable session title. Null until set.

  - `updated_at: string`

    When the session was last updated.

    format: date-time

  - `usage: BetaManagedAgentsBedrockSessionListItemUsage or null`

    Cumulative token usage for the session. A list returns only `input_tokens` and `output_tokens`.

    - `input_tokens: optional number`

      Total input tokens consumed across all turns.

      format: int64

    - `output_tokens: optional number`

      Total output tokens generated across all turns.

      format: int64

- `next_page: optional string or null`

  Opaque cursor for the next page. Null or omitted when there are no more results. Pass as the `page` parameter to navigate forward.

  pattern: ^page_[A-Za-z0-9_-]+$

- `prev_page: optional string or null`

  Opaque cursor for the previous page. Null or omitted on the first page. Pass as the `page` parameter to navigate backward.

  pattern: ^page_[A-Za-z0-9_-]+$
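
To read every session, pass `next_page` back as `page` until it is null or omitted. The following is a minimal sketch of that loop. The helpers `fetch_page` and `list_all_pages` are hypothetical. It assumes the AWS environment variables are set and that `limit` is repeated on each request. It extracts the cursor with `sed` instead of a JSON parser, relying on the documented cursor pattern.

```bash
# Hypothetical helper: fetch one page. $1 is the cursor, empty for the first page.
# Assumption: limit is sent again alongside the cursor on every request.
fetch_page() {
  curl --silent --show-error --fail \
    "https://bedrock.$AWS_REGION.amazonaws.com/anthropic/v1/sessions?limit=100${1:+&page=$1}" \
    -H 'anthropic-version: 2026-10-21' \
    -H 'anthropic-beta: managed-agents-2026-04-01' \
    --aws-sigv4 "aws:amz:$AWS_REGION:bedrock" \
    --user "$AWS_ACCESS_KEY_ID:$AWS_SECRET_ACCESS_KEY" \
    -H "x-amz-security-token: $AWS_SESSION_TOKEN"
}

# Hypothetical helper: print each page's response body until the cursor runs out.
list_all_pages() {
  cursor=""
  while :; do
    body=$(fetch_page "$cursor") || return 1
    printf '%s\n' "$body"
    # Yields an empty string when next_page is null or omitted.
    cursor=$(printf '%s\n' "$body" |
      sed -n 's/.*"next_page": *"\(page_[A-Za-z0-9_-]*\)".*/\1/p')
    [ -n "$cursor" ] || break
  done
}
```

For example, `list_all_pages > sessions.json` writes the response bodies one after another. The cursor pattern allows only URL-safe characters, so the cursor needs no encoding.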

## Example

```bash
curl "https://bedrock.$AWS_REGION.amazonaws.com/anthropic/v1/sessions" \
    -H 'anthropic-version: 2026-10-21' \
    -H 'anthropic-beta: managed-agents-2026-04-01' \
    --aws-sigv4 "aws:amz:$AWS_REGION:bedrock" \
    --user "$AWS_ACCESS_KEY_ID:$AWS_SECRET_ACCESS_KEY" \
    -H "x-amz-security-token: $AWS_SESSION_TOKEN"
```

### Response (200)

```json
{
  "data": [
    {
      "id": "sesn_011CZkZAtmR3yMPDzynEDxu7",
      "agent": {
        "id": "agent_011CZkYpogX7uDKUyvBTophP",
        "version": 1
      },
      "archived_at": null,
      "created_at": "2026-03-15T10:00:00Z",
      "created_by_me": true,
      "resource_arn": null,
      "resources": [
        {
          "id": "sesrsc_011CZkZB2nPq8yVxKdE4wQ1a",
          "memory_store_id": "memstore_01Wf3kQ8tZxB2mVr7HcJ4aNd",
          "type": "memory_store"
        }
      ],
      "status": "idle",
      "title": "Claim 2291",
      "type": "session",
      "updated_at": "2026-03-15T10:00:00Z",
      "usage": {
        "input_tokens": 0,
        "output_tokens": 0
      }
    }
  ],
  "next_page": "page_N",
  "prev_page": "page_N"
}
```
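
The response contains three kinds of `id` field: session, agent, and resource. Here is a minimal sketch that pulls out only the session IDs by matching the documented session ID pattern, as a stand-in for a real JSON parser. The helper `session_ids` is hypothetical, and the input is a trimmed copy of the sample response.

```bash
# Hypothetical helper: read a response on stdin, print one session ID per line.
# LC_ALL=C keeps the character ranges in the pattern strictly ASCII.
session_ids() {
  LC_ALL=C grep -oE '"id": *"sesn_(local_)?01[1-9A-HJ-NP-Za-km-z]{22,}"' |
    cut -d '"' -f 4
}

# Trimmed sample: the agent_ and sesrsc_ IDs do not match the pattern.
response='{"data": [{"id": "sesn_011CZkZAtmR3yMPDzynEDxu7",
  "agent": {"id": "agent_011CZkYpogX7uDKUyvBTophP", "version": 1},
  "resources": [{"id": "sesrsc_011CZkZB2nPq8yVxKdE4wQ1a"}]}]}'

printf '%s\n' "$response" | session_ids
# sesn_011CZkZAtmR3yMPDzynEDxu7
```

For nullable or nested fields such as `title` and `usage`, a JSON-aware tool is the safer choice.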