---
title: List Sessions
url: https://platform.claude.com/docs/en/api/beta/sessions/list
---

# List Sessions

See the [Amazon Bedrock version](/docs/en/api/http/beta/bedrock/sessions/list.md) of this page.

**GET** `/v1/sessions`

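Returns a paginated list of sessions, newest first by default. The results can be filtered by agent, deployment, memory store, status, or creation time.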
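
Collecting every matching session means following the `page` cursor until no cursor remains. Here is a minimal sketch of that loop, which reads the next cursor from the response's `next_page` field. `iter_sessions`, `fetch_page`, the session IDs, and the cursor value are hypothetical, and a stub stands in for the HTTP call.

```python
def iter_sessions(fetch_page, params=None):
    """Hypothetical helper: yield sessions from every page in order."""
    params = dict(params or {})  # copy so the caller's dict is not mutated
    while True:
        body = fetch_page(params)
        # `data` is optional in the response, so treat a missing value as empty.
        yield from body.get("data") or []
        # `next_page` holds the cursor for the next page; null when no more results.
        cursor = body.get("next_page")
        if not cursor:
            return
        # The cursor is opaque: send it back unchanged as `page`.
        params["page"] = cursor


# Hypothetical stub responses keyed by cursor; None is the first page.
FAKE_PAGES = {
    None: {"data": [{"type": "session", "id": "session_a"}], "next_page": "cursor_1"},
    "cursor_1": {"data": [{"type": "session", "id": "session_b"}], "next_page": None},
}


def fake_fetch(params):
    """Stand-in for GET /v1/sessions."""
    return FAKE_PAGES[params.get("page")]


ids = [session["id"] for session in iter_sessions(fake_fetch, {"limit": 1})]
print(ids)  # ['session_a', 'session_b']
```

Because the helper is a generator, a caller that stops early never requests the remaining pages.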

## Query parameters

- `agent_id: optional string`

  Return only sessions created with this agent ID.

- `agent_version: optional number`

  Filter by agent version. Only applies when `agent_id` is also set.

  format: int32

- `"created_at[gt]": optional string`

  Return sessions created after this time (exclusive).

  format: date-time

- `"created_at[gte]": optional string`

  Return sessions created at or after this time (inclusive).

  format: date-time

- `"created_at[lt]": optional string`

  Return sessions created before this time (exclusive).

  format: date-time

- `"created_at[lte]": optional string`

  Return sessions created at or before this time (inclusive).

  format: date-time

- `deployment_id: optional string`

  Return only sessions created by the deployment with this ID.

- `include_archived: optional boolean`

  When `true`, include archived sessions. Defaults to `false` (archived sessions are excluded).

- `limit: optional number`

  Maximum number of results to return.

  format: int32, maximum: 100

- `memory_store_id: optional string`

  Return only sessions whose resources contain a `memory_store` with this ID.

- `order: optional "asc" or "desc"`

  Sort direction for results, ordered by `created_at`. Defaults to `desc` (newest first).

  - `"asc"`

  - `"desc"`

- `page: optional string`

  Opaque pagination cursor from a previous response.

- `"statuses[]": optional array of "rescheduling" or "running" or "idle" or "terminated"`

  Filter by session status. Repeat the parameter to match any of multiple statuses.

  - `"rescheduling"`

    A transient error occurred and the session is retrying automatically.

  - `"running"`

    The agent is actively executing.

  - `"idle"`

    The agent is waiting for input, such as a user message or a tool confirmation. Sessions start in `idle`.

  - `"terminated"`

    The session has ended, either because of an error or because it completed.
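
The bracketed parameter names and the repeated `statuses[]` key are easy to encode incorrectly by hand. This minimal sketch builds the request path from these query parameters. `build_list_sessions_path` and the example dates are hypothetical.

```python
from urllib.parse import urlencode


def build_list_sessions_path(filters, statuses=()):
    """Hypothetical helper: build the path and query for GET /v1/sessions."""
    # Local checks that mirror the documented constraints.
    if "agent_version" in filters and "agent_id" not in filters:
        raise ValueError("agent_version only applies when agent_id is set")
    if filters.get("limit", 0) > 100:
        raise ValueError("limit must be at most 100")

    pairs = []
    for key, value in filters.items():
        if isinstance(value, bool):
            # Write booleans as lowercase true/false.
            value = "true" if value else "false"
        pairs.append((key, value))

    # Repeat `statuses[]` once per value to match any of them.
    pairs.extend(("statuses[]", status) for status in statuses)

    # urlencode percent-encodes the brackets in keys (%5B, %5D).
    query = urlencode(pairs)
    return f"/v1/sessions?{query}" if query else "/v1/sessions"


# Running or idle sessions created in January 2026 (hypothetical dates).
path = build_list_sessions_path(
    {
        "created_at[gte]": "2026-01-01T00:00:00Z",
        "created_at[lt]": "2026-02-01T00:00:00Z",
        "include_archived": True,
        "limit": 50,
    },
    statuses=["running", "idle"],
)
print(path)
```

Pairing `created_at[gte]` with `created_at[lt]` gives a half-open interval, so consecutive time windows neither overlap nor skip a session created exactly on a boundary.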

## Headers

- `"anthropic-version": optional string`

  The version of the Claude API you want to use.

  Read more about [versioning and our version history](https://platform.claude.com/docs/en/api/versioning?sdk=http).

- `"anthropic-beta": optional array of AnthropicBeta`

  Although the header is marked optional, this endpoint is in beta: requests must include `managed-agents-2026-04-01` in this header.

  - `string`

  - `"computer-use-2024-10-22"`

  - `"computer-use-2025-01-24"`

  - `"output-128k-2025-02-19"`

  - `"mcp-client-2025-04-04"`

  - `"mcp-client-2025-11-20"`

  - `"dev-full-thinking-2025-05-14"`

  - `"interleaved-thinking-2025-05-14"`

  - `"code-execution-2025-05-22"`

  - `"context-1m-2025-08-07"`

  - `"context-management-2025-06-27"`

  - `"model-context-window-exceeded-2025-08-26"`

  - `"fast-mode-2026-02-01"`

  - `"output-300k-2026-03-24"`

  - `"user-profiles-2026-03-24"`

  - `"user-profiles-2026-08-18"`

  - `"user-profiles-2026-09-04"`

  - `"advisor-tool-2026-03-01"`

  - `"managed-agents-2026-04-01"`

  - `"dreaming-2026-04-21"`

  - `"thinking-token-count-2026-05-13"`

  - `"server-side-fallback-2026-06-01"`

  - `"server-side-fallback-2026-07-01"`

  - `"fallback-credit-2026-06-01"`

  - `"fallback-credit-2026-07-01"`

  - `"agent-memory-2026-07-22"`

  - `"mid-conversation-tool-changes-2026-07-01"`

  - `"compact-2026-01-12"`

  - `"computer-use-2025-11-24"`

  - `"mcp-tunnels-2026-06-22"`

  - `"structured-outputs-2025-11-13"`

  - `"task-budgets-2026-03-13"`

  - `"thinking-display-updates-2026-08-18"`

  - `"mid-conversation-output-config-2026-07-01"`

  - `"thinking-binding-controls-2026-08-01"`

  - `"mid-conversation-system-clear-at-2026-08-21"`

  - `"compact-2026-09-04"`

  - `"inline-tools-2026-09-15"`

  - `"mcp-client-2026-09-15"`

  - `"ce-plugins-2026-09-01"`

  - `"spend-limit-reads-2026-09-26"`

  - `"telemetry-destinations-2026-08-11"`

  - `"webhooks-2026-10-07"`

  - `"admin-user-sign-out-2026-10-08"`

  - `"message-threads-2026-08-12"`

  - `"analytics-usage-cost-2026-08-24"`

  - `"experimental-claude-tag-2026-10-21"`

  - `"admin-ip-allowlist-2026-10-22"`

  - `"ce-claude-code-managed-settings-2026-10-06"`

  - `"ce-connectors-2026-09-16"`

  - `"ce-project-tags-2026-10-09"`

  - `"efs-2026-10-01"`

  - `"google-managed-data-controls-2026-09-01"`

  - `"mcp-client-2026-11-21"`

  - `"platform-efs-attestation-2026-11-05"`

  - `"resumption-2026-10-08"`

  - `"thinking-display-titles-2026-12-01"`

  - `"user-profiles-billing-2026-10-01"`

- `"anthropic-workspace-id": optional string`

  Optional header to select the Workspace for this request. The value is a Workspace ID (for example, `wrkspc_011CZkZaBF1tNoB5wlCeusgy`).

  Only needed for credentials that can act on more than one Workspace. A credential that belongs to a specific Workspace may omit it; if sent, it must match that Workspace.
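
These headers can be assembled as in the sketch below, which builds a request without sending it. The base URL, the `Authorization: Bearer` header, and the `2026-10-21` version value match this page's example, and several beta names are joined with commas; `build_request` and the placeholder key are hypothetical.

```python
from urllib.request import Request

BASE_URL = "https://api.anthropic.com"  # API host
REQUIRED_BETA = "managed-agents-2026-04-01"


def build_request(api_key, path="/v1/sessions", extra_betas=(), workspace_id=None):
    """Hypothetical helper: prepare (but do not send) a List Sessions request."""
    # Always include the required beta first, without duplicating it.
    betas = [REQUIRED_BETA, *(b for b in extra_betas if b != REQUIRED_BETA)]
    headers = {
        "Authorization": f"Bearer {api_key}",  # authentication header
        "anthropic-version": "2026-10-21",  # API version
        "anthropic-beta": ",".join(betas),  # comma-separated list
    }
    # Only needed when the credential can act on more than one Workspace.
    if workspace_id is not None:
        headers["anthropic-workspace-id"] = workspace_id
    return Request(BASE_URL + path, headers=headers, method="GET")


request = build_request(
    "YOUR_API_KEY",  # hypothetical placeholder
    workspace_id="wrkspc_011CZkZaBF1tNoB5wlCeusgy",
)
print(request.get_method(), request.full_url)
```

Passing the result to `urllib.request.urlopen` would send it. Omitting `workspace_id` suits a credential that belongs to a single Workspace.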

## Returns
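
Many response fields are unions distinguished by a `type` value, and some `null` or absent values imply a default. This minimal sketch shows one way a client might read three of them: `execution_identity`, a custom tool's `permission_policy`, and the `client_tool_results` filter under `url_sources`. The function names and sample values are hypothetical, and the filter logic is a client-side reading of the documented rules, not the server's implementation.

```python
def execution_principal(agent):
    """Hypothetical helper: the role ARN, or the identity type otherwise."""
    identity = agent["execution_identity"]  # always present
    if identity["type"] == "aws_role":
        return identity["role_arn"]
    return identity["type"]


def custom_tool_policy(tool):
    """Hypothetical helper: an absent policy means always_allow."""
    policy = tool.get("permission_policy")
    return policy["type"] if policy else "always_allow"


def custom_tool_contributes_urls(url_sources, tool_name):
    """Hypothetical helper: may web_fetch use URLs from this tool's results?"""
    if url_sources is None:  # not set: every source is allowed
        return True
    rule = url_sources["client_tool_results"]
    if rule is None or rule["type"] == "all":
        return True
    if rule["type"] == "none":
        return False
    if rule["type"] in ("only", "except"):
        # Names are compared exactly, so the match is case-sensitive.
        listed = tool_name in {tool["name"] for tool in rule["tools"]}
        return listed if rule["type"] == "only" else not listed
    raise ValueError(f"unrecognized filter type: {rule['type']}")


# Hypothetical sample: only the `lookup` tool's results contribute URLs.
sources = {
    "client_tool_results": {
        "type": "only",
        "tools": [{"type": "tool_reference", "name": "lookup"}],
    },
    "server_tool_results": None,
    "user_input": None,
}
print(custom_tool_contributes_urls(sources, "lookup"))  # True
print(custom_tool_contributes_urls(sources, "Lookup"))  # False
```

Raising on an unrecognized filter `type` surfaces a schema change instead of silently treating it as allowed.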

- `data: optional array of BetaManagedAgentsSession`

  List of sessions.

  - `type: "session"`

  - `id: string`

  - `agent: BetaManagedAgentsSessionAgent`

    Resolved `agent` definition for a `session`. Snapshot of the `agent` at `session` creation time.

    - `type: "agent"`

    - `id: string`

    - `description: string or null`

    - `execution_identity: BetaManagedAgentsExecutionIdentity`

      Execution principal snapshotted from the agent at session creation. Always present; `{"type": "service_account"}` when runs carry no customer-named principal.

      - `BetaManagedAgentsAWSRoleExecutionIdentity object`

        An AWS IAM role principal as returned in API responses.

        - `type: "aws_role"`

        - `role_arn: string`

          The IAM role's ARN.

      - `BetaManagedAgentsServiceAccountExecutionIdentity object`

        The Anthropic-managed service account as returned in API responses.

        - `type: "service_account"`

    - `mcp_servers: array of BetaManagedAgentsMCPServerURLDefinition`

      - `type: "url"`

      - `name: string`

      - `url: string`

    - `model: BetaManagedAgentsModelConfig`

      Model identifier and configuration.

      - `id: BetaManagedAgentsModel`

        The model that powers the agent.

        See [models](https://docs.anthropic.com/en/docs/models-overview) for additional details and options.

        - `"claude-opus-5-6"`

          Powerful intelligence for coding, knowledge work, and long-running agents

        - `"claude-sonnet-5-6"`

          Efficient model for coding and agents

        - `"claude-fable-5-2"`

          Built for the most ambitious work in coding, enterprise workflows, and the sciences

        - `"claude-haiku-5-5"`

          Fastest model for high-volume, real-time tasks

        - `"claude-sonnet-5-5"`

          Efficient model for coding and agents

        - `"claude-opus-5-5"`

          Powerful intelligence for coding, knowledge work, and long-running agents

        - `"claude-fable-5-1"`

          Frontier intelligence for ambitious tasks across coding, scientific discovery, and enterprise workflows

        - `"claude-sonnet-5"`

          Efficient model for coding and agents

        - `"claude-fable-5"`

          Next generation of intelligence for the hardest knowledge work and coding problems

        - `"claude-opus-5"`

          Powerful intelligence for long-running agents and coding

        - `"claude-opus-4-8"`

          Powerful intelligence for long-running agents and coding

        - `"claude-opus-4-7"`

          Powerful intelligence for long-running agents and coding

        - `"claude-opus-4-6"`

          Powerful intelligence for long-running agents and coding

        - `"claude-sonnet-4-6"`

          Best combination of speed and intelligence

        - `"claude-haiku-4-5"`

        - `"claude-haiku-4-5-20251001"`

        - `"claude-opus-4-5"`

          **Deprecated**: Will reach end-of-life on January 22, 2027. Please migrate to `claude-opus-5-5`. Visit https://docs.anthropic.com/en/docs/resources/model-deprecations for more information.

          Powerful intelligence for long-running agents and coding

        - `"claude-opus-4-5-20251101"`

          **Deprecated**: Will reach end-of-life on January 22, 2027. Please migrate to `claude-opus-5-5`. Visit https://docs.anthropic.com/en/docs/resources/model-deprecations for more information.

          Powerful intelligence for long-running agents and coding

        - `string`

      - `effort: optional BetaManagedAgentsEffortLow or BetaManagedAgentsEffortMedium or BetaManagedAgentsEffortHigh or 2 more`

        How hard Claude works on each inference call. One of `low`, `medium`, `high`, `xhigh`, `max`. Always present; resolved to the per-model default at save time when not supplied.

        - `BetaManagedAgentsEffortLow object`

          Low effort. Favors latency over reasoning depth.

          - `type: "low"`

        - `BetaManagedAgentsEffortMedium object`

          Medium effort. Balances latency and reasoning depth.

          - `type: "medium"`

        - `BetaManagedAgentsEffortHigh object`

          High effort. Favors reasoning depth.

          - `type: "high"`

        - `BetaManagedAgentsEffortXHigh object`

          Extra-high effort. Not all models accept this level.

          - `type: "xhigh"`

        - `BetaManagedAgentsEffortMax object`

          Maximum effort. Favors reasoning depth over latency.

          - `type: "max"`

      - `inference_geo: optional string`

        Geographic region for model inference. When unset, requests fall back to the workspace's `default_inference_geo`.

      - `speed: optional "standard" or "fast"`

        Inference speed mode. `fast` provides significantly faster output token generation at premium pricing. Defaults to `standard`. Not all models support `fast`; invalid combinations are rejected at create time.

        - `"standard"`

        - `"fast"`

    - `multiagent: BetaManagedAgentsSessionMultiagent or null`

      Resolved multiagent orchestration configuration. Null when the agent is single-threaded.

      - `BetaManagedAgentsSessionMultiagentCoordinator object`

        Resolved coordinator topology with full agent definitions for each roster member.

        - `type: "coordinator"`

        - `agents: array of BetaManagedAgentsSessionThreadAgent or BetaManagedAgentsAdvisor`

          Full `agent` definitions the coordinator may spawn as session threads.

          - `BetaManagedAgentsSessionThreadAgent object`

            Resolved `agent` definition for a single `session_thread`. Snapshot of the agent at thread creation time. The multiagent roster is not repeated here; read it from `Session.agent`.

            - `type: "agent"`

            - `id: string`

            - `description: string or null`

            - `execution_identity: BetaManagedAgentsExecutionIdentity`

              Execution principal snapshotted from the agent at session creation. Always present; `{"type": "service_account"}` when runs carry no customer-named principal.

            - `mcp_servers: array of BetaManagedAgentsMCPServerURLDefinition`

              - `type: "url"`

              - `name: string`

              - `url: string`

            - `model: BetaManagedAgentsModelConfig`

              Model identifier and configuration.

            - `name: string`

            - `skills: array of BetaManagedAgentsAnthropicSkill or BetaManagedAgentsCustomSkill`

              - `BetaManagedAgentsAnthropicSkill object`

                A resolved Anthropic-managed skill.

                - `type: "anthropic"`

                - `skill_id: string`

                - `version: string`

              - `BetaManagedAgentsCustomSkill object`

                A resolved user-created custom skill.

                - `type: "custom"`

                - `skill_id: string`

                - `version: string`

            - `system: string or null`

            - `tools: array of BetaManagedAgentsAgentToolset20260401 or BetaManagedAgentsMCPToolset or BetaManagedAgentsCustomTool`

              - `BetaManagedAgentsAgentToolset20260401 object`

                - `type: "agent_toolset_20260401"`

                - `configs: array of BetaManagedAgentsAgentToolConfig`

                  - `BetaManagedAgentsBashToolConfig object`

                    Configuration for the bash tool.

                    - `type: "bash"`

                    - `enabled: boolean`

                    - `name: "bash"`

                    - `permission_policy: BetaManagedAgentsAlwaysAllowPolicy or BetaManagedAgentsAlwaysAskPolicy or BetaManagedAgentsAutoPolicy`

                      Permission policy for tool execution.

                      - `BetaManagedAgentsAlwaysAllowPolicy object`

                        Tool calls are automatically approved without user confirmation.

                        - `type: "always_allow"`

                      - `BetaManagedAgentsAlwaysAskPolicy object`

                        Tool calls require user confirmation before execution.

                        - `type: "always_ask"`

                      - `BetaManagedAgentsAutoPolicy object`

                        The server evaluates each tool call individually, judging from the tool, its input, and the session content so far whether the call is safe to execute or high-risk. Safe calls evaluate to allow, and high-risk calls evaluate to deny. A call the server cannot judge evaluates to ask, or to deny for certain causes, such as the organization being out of credits or having reached a spend limit.

                        - `type: "auto"`

                  - `BetaManagedAgentsEditToolConfig object`

                    Configuration for the edit tool.

                    - `type: "edit"`

                    - `enabled: boolean`

                    - `name: "edit"`

                    - `permission_policy: BetaManagedAgentsAlwaysAllowPolicy or BetaManagedAgentsAlwaysAskPolicy or BetaManagedAgentsAutoPolicy`

                      Permission policy for tool execution.

                      - `BetaManagedAgentsAlwaysAllowPolicy object`

                        Tool calls are automatically approved without user confirmation.

                      - `BetaManagedAgentsAlwaysAskPolicy object`

                        Tool calls require user confirmation before execution.

                      - `BetaManagedAgentsAutoPolicy object`

                        The server evaluates each tool call individually, judging from the tool, its input, and the session content so far whether the call is safe to execute or high-risk. Safe calls evaluate to allow, and high-risk calls evaluate to deny. A call the server cannot judge evaluates to ask, or to deny for certain causes, such as the organization being out of credits or having reached a spend limit.

                  - `BetaManagedAgentsReadToolConfig object`

                    Configuration for the read tool.

                    - `type: "read"`

                    - `enabled: boolean`

                    - `name: "read"`

                    - `permission_policy: BetaManagedAgentsAlwaysAllowPolicy or BetaManagedAgentsAlwaysAskPolicy or BetaManagedAgentsAutoPolicy`

                      Permission policy for tool execution.

                      - `BetaManagedAgentsAlwaysAllowPolicy object`

                        Tool calls are automatically approved without user confirmation.

                      - `BetaManagedAgentsAlwaysAskPolicy object`

                        Tool calls require user confirmation before execution.

                      - `BetaManagedAgentsAutoPolicy object`

                        The server evaluates each tool call individually, judging from the tool, its input, and the session content so far whether the call is safe to execute or high-risk. Safe calls evaluate to allow, and high-risk calls evaluate to deny. A call the server cannot judge evaluates to ask, or to deny for certain causes, such as the organization being out of credits or having reached a spend limit.

                  - `BetaManagedAgentsWriteToolConfig object`

                    Configuration for the write tool.

                    - `type: "write"`

                    - `enabled: boolean`

                    - `name: "write"`

                    - `permission_policy: BetaManagedAgentsAlwaysAllowPolicy or BetaManagedAgentsAlwaysAskPolicy or BetaManagedAgentsAutoPolicy`

                      Permission policy for tool execution.

                      - `BetaManagedAgentsAlwaysAllowPolicy object`

                        Tool calls are automatically approved without user confirmation.

                      - `BetaManagedAgentsAlwaysAskPolicy object`

                        Tool calls require user confirmation before execution.

                      - `BetaManagedAgentsAutoPolicy object`

                        The server evaluates each tool call individually, judging from the tool, its input, and the session content so far whether the call is safe to execute or high-risk. Safe calls evaluate to allow, and high-risk calls evaluate to deny. A call the server cannot judge evaluates to ask, or to deny for certain causes, such as the organization being out of credits or having reached a spend limit.

                  - `BetaManagedAgentsGlobToolConfig object`

                    Configuration for the glob tool.

                    - `type: "glob"`

                    - `enabled: boolean`

                    - `name: "glob"`

                    - `permission_policy: BetaManagedAgentsAlwaysAllowPolicy or BetaManagedAgentsAlwaysAskPolicy or BetaManagedAgentsAutoPolicy`

                      Permission policy for tool execution.

                      - `BetaManagedAgentsAlwaysAllowPolicy object`

                        Tool calls are automatically approved without user confirmation.

                      - `BetaManagedAgentsAlwaysAskPolicy object`

                        Tool calls require user confirmation before execution.

                      - `BetaManagedAgentsAutoPolicy object`

                        The server evaluates each tool call individually, judging from the tool, its input, and the session content so far whether the call is safe to execute or high-risk. Safe calls evaluate to allow, and high-risk calls evaluate to deny. A call the server cannot judge evaluates to ask, or to deny for certain causes, such as the organization being out of credits or having reached a spend limit.

                  - `BetaManagedAgentsGrepToolConfig object`

                    Configuration for the grep tool.

                    - `type: "grep"`

                    - `enabled: boolean`

                    - `name: "grep"`

                    - `permission_policy: BetaManagedAgentsAlwaysAllowPolicy or BetaManagedAgentsAlwaysAskPolicy or BetaManagedAgentsAutoPolicy`

                      Permission policy for tool execution.

                      - `BetaManagedAgentsAlwaysAllowPolicy object`

                        Tool calls are automatically approved without user confirmation.

                      - `BetaManagedAgentsAlwaysAskPolicy object`

                        Tool calls require user confirmation before execution.

                      - `BetaManagedAgentsAutoPolicy object`

                        The server evaluates each tool call individually, judging from the tool, its input, and the session content so far whether the call is safe to execute or high-risk. Safe calls evaluate to allow, and high-risk calls evaluate to deny. A call the server cannot judge evaluates to ask, or to deny for certain causes, such as the organization being out of credits or having reached a spend limit.

                  - `BetaManagedAgentsWebFetchToolConfig object`

                    Configuration for the `web_fetch` tool.

                    - `type: "web_fetch"`

                    - `enabled: boolean`

                    - `name: "web_fetch"`

                    - `permission_policy: BetaManagedAgentsAlwaysAllowPolicy or BetaManagedAgentsAlwaysAskPolicy or BetaManagedAgentsAutoPolicy`

                      Permission policy for tool execution.

                      - `BetaManagedAgentsAlwaysAllowPolicy object`

                        Tool calls are automatically approved without user confirmation.

                      - `BetaManagedAgentsAlwaysAskPolicy object`

                        Tool calls require user confirmation before execution.

                      - `BetaManagedAgentsAutoPolicy object`

                        The server evaluates each tool call individually, judging from the tool, its input, and the session content so far whether the call is safe to execute or high-risk. Safe calls evaluate to allow, and high-risk calls evaluate to deny. A call the server cannot judge evaluates to ask, or to deny for certain causes, such as the organization being out of credits or having reached a spend limit.

                    - `url_sources: BetaManagedAgentsWebFetchURLSources or null`

                      Which sources contribute URLs the tool may fetch, always in the object form. Null when not set, which allows every source.

                      - `client_tool_results: BetaManagedAgentsWebFetchURLSourceToolFilter or null`

                        Which custom tools' results contribute URLs that may be fetched. Null when not set, which allows every custom tool's results.

                        - `BetaManagedAgentsWebFetchURLSourceAll object`

                          Every URL from this source may be fetched. This is the default.

                          - `type: "all"`

                        - `BetaManagedAgentsWebFetchURLSourceNone object`

                          This source contributes no URLs that may be fetched.

                          - `type: "none"`

                        - `BetaManagedAgentsWebFetchURLSourceOnly object`

                          Only the named tools' results contribute URLs that may be fetched.

                          - `type: "only"`

                          - `tools: array of BetaManagedAgentsWebFetchURLSourceToolReference`

                            The tools whose results contribute. Between 1 and 128 entries, each with a unique name. An empty list is rejected; use `"none"` to exclude every tool's results.

                            - `type: "tool_reference"`

                              Must be `"tool_reference"`.

                            - `name: string`

                              Name of the tool. Matching is exact and case-sensitive.

                              minLength: 1, maxLength: 128

                        - `BetaManagedAgentsWebFetchURLSourceExcept object`

                          Every tool's results contribute URLs that may be fetched, except the named tools' results.

                          - `type: "except"`

                          - `tools: array of BetaManagedAgentsWebFetchURLSourceToolReference`

                            The tools whose results do not contribute. Between 1 and 128 entries, each with a unique name. An empty list is rejected; use `"all"` to include every tool's results.

                            - `type: "tool_reference"`

                              Must be `"tool_reference"`.

                            - `name: string`

                              Name of the tool. Matching is exact and case-sensitive.

                              minLength: 1, maxLength: 128

                      - `server_tool_results: BetaManagedAgentsWebFetchURLSourceToolFilter or null`

                        Which of the `web_search` and `web_fetch` tools' results contribute URLs that may be fetched. Null when not set, which allows both.

                      - `user_input: BetaManagedAgentsWebFetchURLSourceUserInput or null`

                        Whether URLs in the text of user messages may be fetched. Null when not set, which allows them.

                        - `BetaManagedAgentsWebFetchURLSourceAll object`

                          Every URL from this source may be fetched. This is the default.

                        - `BetaManagedAgentsWebFetchURLSourceNone object`

                          This source contributes no URLs that may be fetched.

                    - `allowed_domains: optional array of string`

                    - `blocked_domains: optional array of string`

                    - `max_content_tokens: optional number or null`

                      format: int32

                  - `BetaManagedAgentsWebSearchToolConfig object`

                    Configuration for the `web_search` tool.

                    - `type: "web_search"`

                    - `enabled: boolean`

                    - `name: "web_search"`

                    - `permission_policy: BetaManagedAgentsAlwaysAllowPolicy or BetaManagedAgentsAlwaysAskPolicy or BetaManagedAgentsAutoPolicy`

                      Permission policy for tool execution.

                      - `BetaManagedAgentsAlwaysAllowPolicy object`

                        Tool calls are automatically approved without user confirmation.

                      - `BetaManagedAgentsAlwaysAskPolicy object`

                        Tool calls require user confirmation before execution.

                      - `BetaManagedAgentsAutoPolicy object`

                        The server evaluates each tool call individually, judging from the tool, its input, and the session content so far whether the call is safe to execute or high-risk. Safe calls evaluate to allow, and high-risk calls evaluate to deny. A call the server cannot judge evaluates to ask, or to deny for certain causes, such as the organization being out of credits or having reached a spend limit.

                    - `allowed_domains: optional array of string`

                    - `blocked_domains: optional array of string`

                    - `user_location: optional BetaManagedAgentsUserLocation or null`

                      Approximate user location for search result localization.

                      - `type: "approximate"`

                        Location precision. Only `"approximate"` is supported.

                      - `city: optional string or null`

                        City name.

                        minLength: 1, maxLength: 255

                      - `country: optional string or null`

                        Two-letter uppercase country code (ISO 3166-1 alpha-2).

                        pattern: `^[A-Z]{2}$`

                      - `region: optional string or null`

                        Region or state name.

                        minLength: 1, maxLength: 255

                      - `timezone: optional string or null`

                        IANA timezone identifier, e.g. `"America/Los_Angeles"`.

                        minLength: 1, maxLength: 255

                - `default_config: BetaManagedAgentsAgentToolsetDefaultConfig`

                  Resolved default configuration for agent tools.

                  - `enabled: boolean`

                  - `permission_policy: BetaManagedAgentsAlwaysAllowPolicy or BetaManagedAgentsAlwaysAskPolicy or BetaManagedAgentsAutoPolicy`

                    Permission policy for tool execution.

                    - `BetaManagedAgentsAlwaysAllowPolicy object`

                      Tool calls are automatically approved without user confirmation.

                    - `BetaManagedAgentsAlwaysAskPolicy object`

                      Tool calls require user confirmation before execution.

                    - `BetaManagedAgentsAutoPolicy object`

                      The server evaluates each tool call individually, judging from the tool, its input, and the session content so far whether the call is safe to execute or high-risk. Safe calls evaluate to allow, and high-risk calls evaluate to deny. A call the server cannot judge evaluates to ask, or to deny for certain causes, such as the organization being out of credits or having reached a spend limit.

              - `BetaManagedAgentsMCPToolset object`

                - `type: "mcp_toolset"`

                - `configs: array of BetaManagedAgentsMCPToolConfig`

                  - `enabled: boolean`

                  - `name: string`

                  - `permission_policy: BetaManagedAgentsAlwaysAllowPolicy or BetaManagedAgentsAlwaysAskPolicy or BetaManagedAgentsAutoPolicy`

                    Permission policy for tool execution.

                    - `BetaManagedAgentsAlwaysAllowPolicy object`

                      Tool calls are automatically approved without user confirmation.

                    - `BetaManagedAgentsAlwaysAskPolicy object`

                      Tool calls require user confirmation before execution.

                    - `BetaManagedAgentsAutoPolicy object`

                      The server evaluates each tool call individually, judging from the tool, its input, and the session content so far whether the call is safe to execute or high-risk. Safe calls evaluate to allow, and high-risk calls evaluate to deny. A call the server cannot judge evaluates to ask, or to deny for certain causes, such as the organization being out of credits or having reached a spend limit.

                - `default_config: BetaManagedAgentsMCPToolsetDefaultConfig`

                  Resolved default configuration for all tools from an MCP server.

                  - `enabled: boolean`

                  - `permission_policy: BetaManagedAgentsAlwaysAllowPolicy or BetaManagedAgentsAlwaysAskPolicy or BetaManagedAgentsAutoPolicy`

                    Permission policy for tool execution.

                    - `BetaManagedAgentsAlwaysAllowPolicy object`

                      Tool calls are automatically approved without user confirmation.

                    - `BetaManagedAgentsAlwaysAskPolicy object`

                      Tool calls require user confirmation before execution.

                    - `BetaManagedAgentsAutoPolicy object`

                      The server evaluates each tool call individually, judging from the tool, its input, and the session content so far whether the call is safe to execute or high-risk. Safe calls evaluate to allow, and high-risk calls evaluate to deny. A call the server cannot judge evaluates to ask, or to deny for certain causes, such as the organization being out of credits or having reached a spend limit.

                - `mcp_server_name: string`

              - `BetaManagedAgentsCustomTool object`

                A custom tool as returned in API responses.

                - `type: "custom"`

                - `description: string`

                - `input_schema: BetaManagedAgentsCustomToolInputSchema`

                  JSON Schema for custom tool input parameters.

                  - `type: "object"`

                  - `properties: optional map[unknown] or null`

                  - `required: optional array of string or null`

                - `name: string`

                - `permission_policy: optional BetaManagedAgentsAlwaysAllowPolicy or BetaManagedAgentsAlwaysAskPolicy or BetaManagedAgentsAutoPolicy`

                  Permission policy for this tool. May be absent when none was set, which is equivalent to `always_allow`.

                  - `BetaManagedAgentsAlwaysAllowPolicy object`

                    Tool calls are automatically approved without user confirmation.

                  - `BetaManagedAgentsAlwaysAskPolicy object`

                    Tool calls require user confirmation before execution.

                  - `BetaManagedAgentsAutoPolicy object`

                    The server evaluates each tool call individually, using the tool, its input, and the session content so far to judge whether the call is safe to execute or high-risk. Safe calls evaluate to allow, and high-risk calls evaluate to deny. A call the server cannot judge evaluates to ask, or to deny for some causes, for example when the organization is out of credits or has reached a spend limit.

            - `version: number`

              format: int32

          - `BetaManagedAgentsAdvisor object`

            Platform advisor roster entry: a model the session's primary thread may consult mid-turn.

            - `type: "advisor"`

            - `model: string`

              The advisor model ID.

      - `BetaManagedAgentsSessionMultiagent20261001 object`

        Resolved multiagent configuration with three members (`advisor`, `subagents`, and `workflows`), as copied to the `session` at creation.

        - `type: "multiagent_20261001"`

        - `advisor: BetaManagedAgentsMultiagentAdvisor`

          Whether the session's primary thread can consult an advisor model.

          - `BetaManagedAgentsMultiagentAdvisorEnabled object`

            The session's primary thread can consult `model` mid-turn.

            - `type: "enabled"`

            - `model: string`

              The advisor model ID.

          - `BetaManagedAgentsMultiagentAdvisorDisabled object`

            The agent has no advisor.

            - `type: "disabled"`

        - `subagents: BetaManagedAgentsSessionMultiagentSubagents`

          Whether the agent can spawn session threads.

          - `BetaManagedAgentsSessionMultiagentSubagentsEnabled object`

            The agent can spawn session threads.

            - `type: "enabled"`

            - `inline_agents: BetaManagedAgentsMultiagentInlineAgents`

              Whether the agent can define inline (unsaved) agents when it spawns session threads.

              - `BetaManagedAgentsMultiagentInlineAgentsEnabled object`

                The agent can define inline agents.

                - `type: "enabled"`

              - `BetaManagedAgentsMultiagentInlineAgentsDisabled object`

                The agent cannot define inline agents.

                - `type: "disabled"`

            - `predefined_agents: array of BetaManagedAgentsSessionThreadAgent`

              Full `agent` definitions of the saved agents that this agent can spawn as session threads.

              - `type: "agent"`

              - `id: string`

              - `description: string or null`

              - `execution_identity: BetaManagedAgentsExecutionIdentity`

                Execution principal snapshotted from the agent at session creation. Always present; `{"type": "service_account"}` when runs carry no customer-named principal.

              - `mcp_servers: array of BetaManagedAgentsMCPServerURLDefinition`

              - `model: BetaManagedAgentsModelConfig`

                Model identifier and configuration.

              - `name: string`

              - `skills: array of BetaManagedAgentsAnthropicSkill or BetaManagedAgentsCustomSkill`

              - `system: string or null`

              - `tools: array of BetaManagedAgentsAgentToolset20260401 or BetaManagedAgentsMCPToolset or BetaManagedAgentsCustomTool`

              - `version: number`

                format: int32

          - `BetaManagedAgentsMultiagentSubagentsDisabled object`

            The agent cannot spawn session threads.

            - `type: "disabled"`

        - `workflows: BetaManagedAgentsSessionMultiagentWorkflows`

          Whether the agent can start workflow runs.

          - `BetaManagedAgentsSessionMultiagentWorkflowsEnabled object`

            The agent can start workflow runs.

            - `type: "enabled"`

            - `inline_agents: BetaManagedAgentsMultiagentInlineAgents`

              Whether a run's plan can define inline agents, which are not saved.

            - `predefined_agents: array of BetaManagedAgentsSessionThreadAgent`

              Full `agent` definitions of the saved agents that a run's plan can use.

              - `type: "agent"`

              - `id: string`

              - `description: string or null`

              - `execution_identity: BetaManagedAgentsExecutionIdentity`

                Execution principal snapshotted from the agent at session creation. Always present; `{"type": "service_account"}` when runs carry no customer-named principal.

              - `mcp_servers: array of BetaManagedAgentsMCPServerURLDefinition`

              - `model: BetaManagedAgentsModelConfig`

                Model identifier and configuration.

              - `name: string`

              - `skills: array of BetaManagedAgentsAnthropicSkill or BetaManagedAgentsCustomSkill`

              - `system: string or null`

              - `tools: array of BetaManagedAgentsAgentToolset20260401 or BetaManagedAgentsMCPToolset or BetaManagedAgentsCustomTool`

              - `version: number`

                format: int32

          - `BetaManagedAgentsMultiagentWorkflowsDisabled object`

            The agent cannot start workflow runs.

            - `type: "disabled"`

    - `name: string`

    - `skills: array of BetaManagedAgentsAnthropicSkill or BetaManagedAgentsCustomSkill`

      - `BetaManagedAgentsAnthropicSkill object`

        A resolved Anthropic-managed skill.

      - `BetaManagedAgentsCustomSkill object`

        A resolved user-created custom skill.

    - `system: string or null`

    - `tools: array of BetaManagedAgentsAgentToolset20260401 or BetaManagedAgentsMCPToolset or BetaManagedAgentsCustomTool`

      - `BetaManagedAgentsAgentToolset20260401 object`

      - `BetaManagedAgentsMCPToolset object`

      - `BetaManagedAgentsCustomTool object`

        A custom tool as returned in API responses.

    - `version: number`

      format: int32

  - `archived_at: string or null`

    When the session was archived. Null if not archived.

    format: date-time

  - `async_tools: BetaManagedAgentsSessionAsyncTools`

    Whether the agent can keep working and respond to messages while its tool calls run.

    - `BetaManagedAgentsSessionAsyncToolsEnabled object`

      The agent can keep working while its tool calls run.

      - `type: "enabled"`

    - `BetaManagedAgentsSessionAsyncToolsDisabled object`

      The agent waits for the results of its tool calls before resuming work.

      - `type: "disabled"`

  - `budget: BetaManagedAgentsBudgetLimit or null`

    The session's enforced spend ceiling, or null when no budget is set.

    - `type: "limit"`

    - `max_list_cost: BetaMonetaryAmount`

      Maximum list cost the session may accrue. List price is used regardless of any negotiated discount, so the cap takes effect at or before the point where the actual charge reaches this amount.

      - `amount: string`

        Amount in minor units of the currency, as an integer decimal string with no leading zeros: `"2500"` is $25.00 and `"50"` is fifty cents. The value is a string rather than a number so that no floating-point rounding is ever applied.

        maxLength: 19, pattern: ^(0|[1-9]\d*)$

      - `currency: BetaCurrency`

        Uppercase ISO-4217 currency code. `USD` is the only currency currently supported; the accepted set is closed and grows only when a new currency is priced.

  - `created_at: string`

    A timestamp in RFC 3339 format.

    format: date-time

  - `environment_id: string`

  - `metadata: map[string]`

  - `outcome_evaluations: array of BetaManagedAgentsOutcomeEvaluationResource`

    Per-outcome evaluation state. One entry per `define_outcome` event sent to the session.

    - `type: "outcome_evaluation"`

    - `completed_at: string or null`

      When the outcome reached a terminal result. Null while `pending`/`running`/`evaluating`.

      format: date-time

    - `description: string`

      What the agent should produce.

    - `explanation: string or null`

      Grader's verdict text from the most recent evaluation. For `satisfied`, it explains why the criteria are met; for `needs_revision` (intermediate), what is missing; for `failed`, why the outcome is unrecoverable.

    - `iteration: number`

      0-indexed revision cycle the outcome is currently on.

      format: int32

    - `outcome_id: string`

      Server-generated ID for this outcome, prefixed with `outc_`.

    - `result: string`

      Current evaluation state. `pending` before the agent begins work; `running` while producing or revising; `evaluating` while the grader scores; `satisfied`/`max_iterations_reached`/`failed`/`interrupted` are terminal.

  - `resources: array of BetaManagedAgentsSessionResource`

    - `BetaManagedAgentsGitHubRepositoryResource object`

      - `type: "github_repository"`

      - `id: string`

      - `created_at: string`

        A timestamp in RFC 3339 format.

        format: date-time

      - `mount_path: string`

      - `updated_at: string`

        A timestamp in RFC 3339 format.

        format: date-time

      - `url: string`

      - `checkout: optional BetaManagedAgentsBranchCheckout or BetaManagedAgentsCommitCheckout or null`

        - `BetaManagedAgentsBranchCheckout object`

          - `type: "branch"`

          - `name: string`

            Branch name to check out.

            minLength: 1, maxLength: 255

        - `BetaManagedAgentsCommitCheckout object`

          - `type: "commit"`

          - `sha: string`

            Full commit SHA to check out.

            minLength: 7, maxLength: 64, pattern: ^[0-9a-fA-F]+$

    - `BetaManagedAgentsFileResource object`

      - `type: "file"`

      - `id: string`

      - `created_at: string`

        A timestamp in RFC 3339 format.

        format: date-time

      - `file_id: string`

      - `mount_path: string`

      - `updated_at: string`

        A timestamp in RFC 3339 format.

        format: date-time

    - `BetaManagedAgentsMemoryStoreResource object`

      A memory store attached to an agent session.

      - `type: "memory_store"`

      - `memory_store_id: string`

        The memory store ID (`memstore_...`). Must belong to the caller's organization and workspace.

        pattern: ^memstore_[a-zA-Z0-9_]+$

      - `access: optional "read_write" or "read_only" or null`

        Access mode for the mounted store. Defaults to `read_write`. `read_only` mounts the store as a read-only filesystem.

        - `"read_write"`

        - `"read_only"`

      - `description: optional string`

        Description of the memory store, snapshotted at attach time. Rendered into the agent's system prompt. Empty string when the store has no description.

      - `instructions: optional string or null`

        Per-attachment guidance for the agent on how to use this store. Rendered into the memory section of the system prompt. Maximum 4096 characters.

        maxLength: 4096

      - `mount_path: optional string or null`

        Filesystem path where the store is mounted in the session container, e.g. `/mnt/memory/user-preferences`. Derived from the store's name. Output-only.

      - `name: optional string or null`

        Display name of the memory store, snapshotted at attach time. Later edits to the store's name do not propagate to this resource.

  - `stats: BetaManagedAgentsSessionStats`

    Timing statistics for the session.

    - `active_seconds: optional number`

      Cumulative time in seconds spent in `running` status, summed across the session's threads. Excludes idle time.

      format: double

    - `duration_seconds: optional number`

      Elapsed time in seconds since session creation. For terminated sessions, frozen at the final update.

      format: double

  - `status: "rescheduling" or "running" or "idle" or "terminated"`

    - `"rescheduling"`

      A transient error occurred, and the session is retrying automatically.

    - `"running"`

      Agent is actively executing.

    - `"idle"`

      Agent is waiting for input, including user messages or tool confirmations. Sessions start in idle.

    - `"terminated"`

      Session has ended, either because of an error or because it completed.

  - `title: string or null`

  - `updated_at: string`

    A timestamp in RFC 3339 format.

    format: date-time

  - `usage: BetaManagedAgentsSessionUsage`

    Cumulative usage for the session: tokens, active time, list cost, and server tool requests.

    - `active_seconds: optional number`

      Cumulative time in seconds during which the session had at least one thread in `running` status. Overlapping activity from concurrent threads is counted once, unlike `stats.active_seconds`, which sums each thread's own active time. This is the duration the session's runtime cost is priced on.

      format: double

    - `cache_creation: optional BetaManagedAgentsCacheCreationUsage`

      Tokens used to create prompt cache entries, broken down by cache TTL.

      - `ephemeral_1h_input_tokens: optional number`

        Tokens used to create 1-hour ephemeral cache entries.

        format: int64

      - `ephemeral_5m_input_tokens: optional number`

        Tokens used to create 5-minute ephemeral cache entries.

        format: int64

    - `cache_read_input_tokens: optional number`

      Total tokens read from prompt cache.

      format: int64

    - `input_tokens: optional number`

      Total input tokens consumed across all turns.

      format: int64

    - `list_cost: optional BetaMonetaryAmount or null`

      Cumulative list cost of the session across all turns, priced at public list rates. Absent until cost tracking is available for the session.

    - `output_tokens: optional number`

      Total output tokens generated across all turns.

      format: int64

    - `server_tool_use: optional BetaManagedAgentsServerToolUsage or null`

      Cumulative server-executed tool usage across all turns. Absent until server-tool tracking is available for the session.

      - `web_fetch_requests: optional number`

        Number of server-executed web fetch requests.

        format: int32

      - `web_search_requests: optional number`

        Number of server-executed web search requests.

        format: int32

  - `vault_ids: array of string`

    Vault IDs attached to the session at creation. Empty when no vaults were supplied.

  - `deployment_id: optional string or null`

    Deployment ID when the session was created from a deployment reference. Null otherwise.

- `next_page: optional string or null`

  Opaque cursor for the next page. Null when there are no more results. Pass as the `page` parameter to navigate forward.

- `prev_page: optional string or null`

  Opaque cursor for the previous page. Null when on the first page. Pass as the `page` parameter to navigate backward.
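
Two of the field rules above are easy to mishandle on the client: `amount` is a minor-unit string, and only some `outcome_evaluations[].result` values are terminal. A minimal sketch of both, assuming `USD` (two decimal places). The helper names `format_usd` and `is_terminal_outcome` are hypothetical and not part of the API.

```bash
# Hypothetical helper: render a minor-unit `amount` string as dollars.
# Assumes a currency with two decimal places (USD).
format_usd() {
  amount=$1
  # Left-pad to three digits so there is always a whole-dollar part.
  while [ "${#amount}" -lt 3 ]; do amount="0$amount"; done
  dollars=${amount%??}          # everything except the last two digits
  cents=${amount#"$dollars"}    # the last two digits
  printf '$%s.%s\n' "$dollars" "$cents"
}

# Hypothetical helper: succeed only for the results listed as terminal.
is_terminal_outcome() {
  case $1 in
    satisfied|max_iterations_reached|failed|interrupted) return 0 ;;
    *) return 1 ;;
  esac
}

format_usd 2500   # $25.00
format_usd 50     # $0.50
```

`format_usd` slices the string instead of using shell arithmetic, because a 19-digit `amount` can exceed the signed 64-bit integer range.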

## Example

```bash
curl https://api.anthropic.com/v1/sessions \
    -H 'anthropic-version: 2026-10-21' \
    -H 'anthropic-beta: managed-agents-2026-04-01' \
    -H "Authorization: Bearer $ANTHROPIC_API_KEY"
```
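
The request above uses no filters. One possible way to combine query parameters is sketched here: it lists `running` and `idle` sessions created at or after a given time, oldest first. The function name `list_open_sessions` is hypothetical, and the chosen filter values are only illustrative.

```bash
# Hypothetical wrapper; $1 is an RFC 3339 timestamp.
# -G appends the --data-urlencode pairs to the URL as a query string.
# Repeating statuses[] matches sessions in any of the given statuses.
list_open_sessions() {
  curl -sS -G https://api.anthropic.com/v1/sessions \
      -H 'anthropic-version: 2026-10-21' \
      -H 'anthropic-beta: managed-agents-2026-04-01' \
      -H "Authorization: Bearer $ANTHROPIC_API_KEY" \
      --data-urlencode 'statuses[]=running' \
      --data-urlencode 'statuses[]=idle' \
      --data-urlencode "created_at[gte]=$1" \
      --data-urlencode 'order=asc' \
      --data-urlencode 'limit=20'
}
```

For example, `list_open_sessions 2026-03-01T00:00:00Z`. `--data-urlencode` percent-encodes each value, which matters for timestamps with a `+` offset.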

### Response (200)

```json
{
  "data": [
    {
      "id": "sesn_011CZkZAtmR3yMPDzynEDxu7",
      "agent": {
        "id": "agent_011CZkYpogX7uDKUyvBTophP",
        "description": "A general-purpose starter agent.",
        "execution_identity": {
          "type": "service_account"
        },
        "mcp_servers": [
          {
            "name": "example-mcp",
            "type": "url",
            "url": "https://example-server.modelcontextprotocol.io/sse"
          }
        ],
        "model": {
          "id": "claude-opus-5-5",
          "effort": {
            "type": "low"
          },
          "inference_geo": "inference_geo",
          "speed": "standard"
        },
        "multiagent": null,
        "name": "My First Agent",
        "skills": [
          {
            "skill_id": "xlsx",
            "type": "anthropic",
            "version": "1"
          },
          {
            "skill_id": "skill_011CZkZFNu9hAbo3jZPRgTmx",
            "type": "custom",
            "version": "2"
          }
        ],
        "system": "You are a general-purpose agent that can research, write code, run commands, and use connected tools to complete the user's task end to end.",
        "tools": [
          {
            "configs": [],
            "default_config": {
              "enabled": true,
              "permission_policy": {
                "type": "always_ask"
              }
            },
            "type": "agent_toolset_20260401"
          }
        ],
        "type": "agent",
        "version": 1
      },
      "archived_at": null,
      "async_tools": {
        "type": "disabled"
      },
      "budget": null,
      "created_at": "2026-03-15T10:00:00Z",
      "environment_id": "env_011CZkZ9X2dpNyB7HsEFoRfW",
      "metadata": {},
      "outcome_evaluations": [
        {
          "completed_at": "2026-03-15T10:02:31Z",
          "description": "Produce a 2-page summary as summary.md",
          "explanation": "All five sections present with inline citations.",
          "iteration": 0,
          "outcome_id": "outc_011CZkZRSw2kEfs6ncTVmjxP",
          "result": "satisfied",
          "type": "outcome_evaluation"
        }
      ],
      "resources": [
        {
          "id": "sesrsc_011CZkZBJq5dWxk9fVLNcPht",
          "created_at": "2026-03-15T10:00:00Z",
          "file_id": "file_011CNha8iCJcU1wXNR6q4V8w",
          "mount_path": "/uploads/receipt.pdf",
          "type": "file",
          "updated_at": "2026-03-15T10:00:00Z"
        },
        {
          "id": "sesrsc_011CZkZCKr6eXym1gWMPdQiu",
          "created_at": "2026-03-15T10:00:00Z",
          "mount_path": "/workspace/example-repo",
          "type": "github_repository",
          "updated_at": "2026-03-15T10:00:00Z",
          "url": "https://github.com/example-org/example-repo",
          "checkout": {
            "name": "main",
            "type": "branch"
          }
        }
      ],
      "stats": {
        "active_seconds": 0,
        "duration_seconds": 0
      },
      "status": "idle",
      "title": "Order #1234 inquiry",
      "type": "session",
      "updated_at": "2026-03-15T10:00:00Z",
      "usage": {
        "active_seconds": 0,
        "cache_creation": {
          "ephemeral_1h_input_tokens": 0,
          "ephemeral_5m_input_tokens": 0
        },
        "cache_read_input_tokens": 0,
        "input_tokens": 0,
        "list_cost": {
          "amount": "2500",
          "currency": "USD"
        },
        "output_tokens": 0,
        "server_tool_use": {
          "web_fetch_requests": 0,
          "web_search_requests": 3
        }
      },
      "vault_ids": [
        "vlt_011CZkZDLs7fYzm1hXNPeRjv"
      ],
      "deployment_id": "deployment_id"
    }
  ],
  "next_page": "page_MjAyNS0wNS0xNFQwMDowMDowMFo=",
  "prev_page": "page_MjAyNS0wNS0xM1QwMDowMDowMFo="
}
```
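
A non-null `next_page`, as in this response, means more results are available. A minimal pagination sketch, assuming `jq` is installed. The function name `list_all_session_ids` is hypothetical.

```bash
# Hypothetical helper: print every session ID by following next_page.
# Assumes jq is available.
list_all_session_ids() {
  page=""
  while :; do
    # Send the cursor only after the first request.
    if [ -n "$page" ]; then
      set -- --data-urlencode "page=$page"
    else
      set --
    fi
    # -f makes curl exit non-zero on HTTP errors, which stops the loop.
    body=$(curl -sSf -G https://api.anthropic.com/v1/sessions \
        -H 'anthropic-version: 2026-10-21' \
        -H 'anthropic-beta: managed-agents-2026-04-01' \
        -H "Authorization: Bearer $ANTHROPIC_API_KEY" \
        --data-urlencode 'limit=100' "$@") || return 1
    printf '%s' "$body" | jq -r '.data[].id'
    # A null or absent next_page yields an empty string.
    page=$(printf '%s' "$body" | jq -r '.next_page // empty')
    [ -n "$page" ] || break
  done
}
```

The cursor is opaque, so the sketch passes it back unchanged and lets curl percent-encode characters such as the trailing `=`.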

## Example (Claude Platform on AWS)

```bash
curl https://aws-external-anthropic.$AWS_REGION.api.aws/v1/sessions \
    -H 'anthropic-version: 2026-10-21' \
    -H 'anthropic-beta: managed-agents-2026-04-01' \
    --aws-sigv4 "aws:amz:$AWS_REGION:aws-external-anthropic" \
    --user "$AWS_ACCESS_KEY_ID:$AWS_SECRET_ACCESS_KEY" \
    -H "x-amz-security-token: $AWS_SESSION_TOKEN" \
    -H "anthropic-workspace-id: $ANTHROPIC_AWS_WORKSPACE_ID"
```

## Example (Google Cloud, Anthropic managed)

```bash
curl https://claude.googleapis.com/v1/projects/$ANTHROPIC_GOOGLE_CLOUD_PROJECT/locations/global/workspaces/$ANTHROPIC_GOOGLE_CLOUD_WORKSPACE_ID/invoke/v1/sessions \
    -H 'anthropic-version: 2026-10-21' \
    -H 'anthropic-beta: managed-agents-2026-04-01' \
    -H "Authorization: Bearer $(gcloud auth application-default print-access-token)"
```