---
title: List Skill Versions
url: https://platform.claude.com/docs/en/api/beta/skills/versions/list
---

# List Skill Versions

**GET** `/v1/skills/{skill_id}/versions`

Lists the versions of the skill identified by `skill_id`, one page at a time.

## Path parameters

- `skill_id: string`

  Unique identifier for the skill.

  The format and length of IDs may change over time.

## Query parameters

- `limit: optional number`

  Number of results to return per page.

  Ranges from `1` to `1000`. Defaults to `20`.

  default: 20, minimum: 1, maximum: 1000

- `page: optional string`

  Pagination token. Set it to the `next_page` value from the previous response to fetch the following page.
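
The two query parameters can be combined as in this minimal sketch, which checks `limit` against the documented range and sends `page` only when a token is supplied. The function name `fetch_versions_page` is hypothetical, and the sketch assumes `SKILL_ID` and `ANTHROPIC_API_KEY` are set in the environment.

```bash
# Hypothetical helper: fetch a single page of skill versions.
# Usage: fetch_versions_page [LIMIT] [PAGE_TOKEN]
# Assumes SKILL_ID and ANTHROPIC_API_KEY are set.
fetch_versions_page() {
  limit=${1:-20}   # documented default
  page=${2:-}

  # Reject non-numeric values before comparing against the range.
  case $limit in
    *[!0-9]*) echo "limit must be an integer" >&2; return 2 ;;
  esac
  if [ "$limit" -lt 1 ] || [ "$limit" -gt 1000 ]; then
    echo "limit must be between 1 and 1000" >&2
    return 2
  fi

  # Collect query parameters; `page` is added only when a token was given.
  set -- --data-urlencode "limit=$limit"
  if [ -n "$page" ]; then
    set -- "$@" --data-urlencode "page=$page"
  fi

  # -G appends the URL-encoded parameters to the URL and sends a GET request.
  curl -sS -G "https://api.anthropic.com/v1/skills/$SKILL_ID/versions" "$@" \
    -H 'anthropic-version: 2026-10-21' \
    -H "Authorization: Bearer $ANTHROPIC_API_KEY"
}
```

For example, `fetch_versions_page 50` requests the first 50 results. URL-encoding the token avoids making assumptions about which characters it may contain.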

## Headers

- `"anthropic-version": optional string`

  The version of the Claude API you want to use.

  Read more about [versioning and our version history](https://platform.claude.com/docs/en/api/versioning?sdk=http).

- `"anthropic-beta": optional array of AnthropicBeta`

  Optional header to specify the beta version(s) you want to use.

  - `string`

  - `"computer-use-2024-10-22"`

  - `"computer-use-2025-01-24"`

  - `"output-128k-2025-02-19"`

  - `"mcp-client-2025-04-04"`

  - `"mcp-client-2025-11-20"`

  - `"dev-full-thinking-2025-05-14"`

  - `"interleaved-thinking-2025-05-14"`

  - `"code-execution-2025-05-22"`

  - `"context-1m-2025-08-07"`

  - `"context-management-2025-06-27"`

  - `"model-context-window-exceeded-2025-08-26"`

  - `"fast-mode-2026-02-01"`

  - `"output-300k-2026-03-24"`

  - `"user-profiles-2026-03-24"`

  - `"user-profiles-2026-08-18"`

  - `"user-profiles-2026-09-04"`

  - `"advisor-tool-2026-03-01"`

  - `"managed-agents-2026-04-01"`

  - `"dreaming-2026-04-21"`

  - `"thinking-token-count-2026-05-13"`

  - `"server-side-fallback-2026-06-01"`

  - `"server-side-fallback-2026-07-01"`

  - `"fallback-credit-2026-06-01"`

  - `"fallback-credit-2026-07-01"`

  - `"agent-memory-2026-07-22"`

  - `"mid-conversation-tool-changes-2026-07-01"`

  - `"compact-2026-01-12"`

  - `"computer-use-2025-11-24"`

  - `"mcp-tunnels-2026-06-22"`

  - `"structured-outputs-2025-11-13"`

  - `"task-budgets-2026-03-13"`

  - `"thinking-display-updates-2026-08-18"`

  - `"mid-conversation-output-config-2026-07-01"`

  - `"thinking-binding-controls-2026-08-01"`

  - `"mid-conversation-system-clear-at-2026-08-21"`

  - `"compact-2026-09-04"`

  - `"inline-tools-2026-09-15"`

  - `"mcp-client-2026-09-15"`

  - `"ce-plugins-2026-09-01"`

  - `"spend-limit-reads-2026-09-26"`

  - `"telemetry-destinations-2026-08-11"`

  - `"webhooks-2026-10-07"`

  - `"admin-user-sign-out-2026-10-08"`

  - `"message-threads-2026-08-12"`

  - `"analytics-usage-cost-2026-08-24"`

  - `"experimental-claude-tag-2026-10-21"`

  - `"admin-ip-allowlist-2026-10-22"`

  - `"ce-claude-code-managed-settings-2026-10-06"`

  - `"ce-connectors-2026-09-16"`

  - `"ce-project-tags-2026-10-09"`

  - `"efs-2026-10-01"`

  - `"google-managed-data-controls-2026-09-01"`

  - `"mcp-client-2026-11-21"`

  - `"platform-efs-attestation-2026-11-05"`

  - `"resumption-2026-10-08"`

  - `"thinking-display-titles-2026-12-01"`

  - `"user-profiles-billing-2026-10-01"`

- `"anthropic-workspace-id": optional string`

  Optional header to select the Workspace for this request. The value is a Workspace ID (for example, `wrkspc_011CZkZaBF1tNoB5wlCeusgy`).

  Only needed for credentials that can act on more than one Workspace. A credential that belongs to a specific Workspace may omit it; if sent, it must match that Workspace.
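
One way to send the optional headers only when they are needed is sketched below. The function name `list_versions_with_headers` and the variable `WORKSPACE_ID` are hypothetical, and the sketch assumes that multiple beta versions are sent as one comma-separated `anthropic-beta` value.

```bash
# Hypothetical helper: list versions, adding optional headers when provided.
# Usage: list_versions_with_headers [BETA_NAME ...]
# Assumes SKILL_ID and ANTHROPIC_API_KEY are set.
list_versions_with_headers() {
  # Assumption: several betas are joined with commas in a single header.
  betas=$(IFS=,; printf '%s' "$*")

  set -- -H 'anthropic-version: 2026-10-21' \
    -H "Authorization: Bearer $ANTHROPIC_API_KEY"

  # Send anthropic-beta only if at least one beta name was passed.
  if [ -n "$betas" ]; then
    set -- "$@" -H "anthropic-beta: $betas"
  fi

  # WORKSPACE_ID is a hypothetical variable; leave it unset for
  # credentials that belong to a single Workspace.
  if [ -n "${WORKSPACE_ID:-}" ]; then
    set -- "$@" -H "anthropic-workspace-id: $WORKSPACE_ID"
  fi

  curl -sS "https://api.anthropic.com/v1/skills/$SKILL_ID/versions" "$@"
}
```

Called with no arguments and no `WORKSPACE_ID`, the function sends only the version and authorization headers.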

## Returns

- `data: array of BetaSkillVersion`

  List of skill versions.

  - `type: "skill_version"`

    Object type.

    For Skill Versions, this is always `"skill_version"`.

    default: skill_version

  - `id: string`

    Unique identifier for this Skill Version. Use the `id` to address the
    version in paths and to pin it in references.

  - `created_at: string`

    ISO 8601 timestamp of when the skill was created.

    format: date-time

  - `description: string`

    Description of the skill version.

    This is extracted from the SKILL.md file in the skill upload.

  - `name: string`

    The Skill's immutable kebab-case slug, set at creation from the first
    upload's SKILL.md frontmatter `name` (or its enclosing directory). Every
    later upload must resolve to the same value. The slug is also the top-level
    directory of the Skill's mounted files and the base name of a downloaded
    archive.

  - `skill_id: string`

    Unique identifier for the skill.

    The format and length of IDs may change over time.

- `next_page: string or null`

  Token for fetching the next page of results.

  Pass this value as the `page` parameter in the next request. If it is `null`, there are no more results.
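
To collect every version rather than a single page, a client can keep passing `next_page` back until it is `null`. This is a minimal sketch of that loop; `list_all_version_ids` is a hypothetical name, and it assumes `jq` is installed and that `SKILL_ID` and `ANTHROPIC_API_KEY` are set.

```bash
# Hypothetical helper: print the id of every version, following next_page.
# Assumes jq is installed and SKILL_ID and ANTHROPIC_API_KEY are set.
list_all_version_ids() {
  page=''
  while :; do
    # Request the largest allowed page to keep round trips low.
    set -- --data-urlencode 'limit=1000'
    if [ -n "$page" ]; then
      set -- "$@" --data-urlencode "page=$page"
    fi

    # --fail makes curl exit non-zero on HTTP status 400 and above.
    body=$(curl -sS --fail -G \
      "https://api.anthropic.com/v1/skills/$SKILL_ID/versions" "$@" \
      -H 'anthropic-version: 2026-10-21' \
      -H "Authorization: Bearer $ANTHROPIC_API_KEY") || return 1

    printf '%s\n' "$body" | jq -r '.data[].id'

    # `// empty` turns a null next_page into an empty string, ending the loop.
    page=$(printf '%s\n' "$body" | jq -r '.next_page // empty')
    [ -n "$page" ] || break
  done
}
```

The loop stops on `next_page` rather than on the size of `data`, since `null` is the documented signal that no results remain.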

## Errors

Each code below is the value of `error.details.error_code` in the response body.

Like any method, this one can also return the general [HTTP errors](https://platform.claude.com/docs/en/api/errors?sdk=http).

- `claude_code_key_creator_not_member` (HTTP status 400)

  The API key belongs to the Claude Code workspace, and the user who created it is no longer a member of the organization or of that workspace.

- `organization_on_hold` (HTTP status 400)

  Anthropic has disabled the organization for trust and safety reasons. An organization disabled for any other reason, such as billing, does not get this code. `appeal_url`, when present, is where the organization can appeal.
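
Because both codes share HTTP status 400, a client needs to read `error.details.error_code` to tell them apart. The sketch below does this with `jq`; `explain_error` is a hypothetical name.

```bash
# Hypothetical helper: read an error response body on stdin and describe it.
# Assumes jq is installed.
explain_error() {
  body=$(cat)
  code=$(printf '%s\n' "$body" | jq -r '.error.details.error_code // empty')

  case $code in
    claude_code_key_creator_not_member)
      echo "The key's creator is no longer a member of the organization or workspace."
      ;;
    organization_on_hold)
      echo "The organization is on hold."
      ;;
    *)
      # No recognized code: treat it as a general HTTP error.
      echo "Unrecognized error: ${code:-no error_code}"
      ;;
  esac
}
```

For example, `explain_error < response.json` (a hypothetical file holding a saved error body) prints a one-line summary.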

## Example

```bash
curl "https://api.anthropic.com/v1/skills/$SKILL_ID/versions" \
    -H 'anthropic-version: 2026-10-21' \
    -H "Authorization: Bearer $ANTHROPIC_API_KEY"
```

### Response (200)

```json
{
  "data": [
    {
      "id": "id",
      "created_at": "2024-10-30T23:58:27.427722Z",
      "description": "description",
      "name": "name",
      "skill_id": "skill_01JAbcdefghijklmnopqrstuvw",
      "type": "skill_version"
    }
  ],
  "next_page": "next_page"
}
```

## Example (Claude Platform on AWS)

```bash
# Signs the request with AWS SigV4 (--aws-sigv4 requires curl 7.75.0 or later).
curl "https://aws-external-anthropic.$AWS_REGION.api.aws/v1/skills/$SKILL_ID/versions" \
    -H 'anthropic-version: 2026-10-21' \
    --aws-sigv4 "aws:amz:$AWS_REGION:aws-external-anthropic" \
    --user "$AWS_ACCESS_KEY_ID:$AWS_SECRET_ACCESS_KEY" \
    -H "x-amz-security-token: $AWS_SESSION_TOKEN" \
    -H "anthropic-workspace-id: $ANTHROPIC_AWS_WORKSPACE_ID"
```

## Example (Google Cloud, Anthropic managed)

```bash
curl "https://claude.googleapis.com/v1/projects/$ANTHROPIC_GOOGLE_CLOUD_PROJECT/locations/global/workspaces/$ANTHROPIC_GOOGLE_CLOUD_WORKSPACE_ID/invoke/v1/skills/$SKILL_ID/versions" \
    -H 'anthropic-version: 2026-10-21' \
    -H "Authorization: Bearer $(gcloud auth application-default print-access-token)"
```

## Example (Microsoft Foundry)

```bash
curl "https://$ANTHROPIC_FOUNDRY_RESOURCE.services.ai.azure.com/anthropic/v1/skills/$SKILL_ID/versions" \
    -H 'anthropic-version: 2026-10-21' \
    -H "api-key: $ANTHROPIC_FOUNDRY_API_KEY"
```