---
title: List Skills
url: https://platform.claude.com/docs/en/api/beta/skills/list
---

# List Skills

**GET** `/v1/skills`

Returns a paginated list of skills, optionally filtered by source.

## Query parameters

- `limit: optional number`

  Number of results to return per page.

  Ranges from `1` to `1000`. Defaults to `20`.

  default: 20, minimum: 1, maximum: 1000

- `page: optional string`

  Pagination token for fetching a specific page of results.

  Pass the value from a previous response's `next_page` field to get the next page of results.

- `source: optional string`

  Filter skills by source.

  If provided, only skills from the specified source are returned:

  * `"custom"`: only return user-created skills
  * `"anthropic"`: only return Anthropic-created skills
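
A minimal sketch of passing `limit` and `source` in the query string. The function name `list_skills` and its client-side range check are hypothetical. The URL, version header, and authorization header are taken from the Example section.

```bash
# Hypothetical helper: fetch one page of skills, optionally filtered by source.
# Usage: list_skills [LIMIT] [SOURCE]
list_skills() {
  local limit="${1:-20}"      # 20 is the documented default
  local skill_source="${2:-}" # "custom", "anthropic", or empty for no filter

  # Reject non-numeric input before comparing it as an integer.
  case "$limit" in
    *[!0-9]*)
      echo "limit must be an integer" >&2
      return 1
      ;;
  esac

  # Enforce the documented range of 1 to 1000 before sending a request.
  if [ "$limit" -lt 1 ] || [ "$limit" -gt 1000 ]; then
    echo "limit must be between 1 and 1000" >&2
    return 1
  fi

  # -G appends the --data-urlencode pairs to the URL and sends a GET request.
  # The ${var:+...} expansion adds the source pair only when a filter is given.
  curl -sS -G https://api.anthropic.com/v1/skills \
      --data-urlencode "limit=$limit" \
      ${skill_source:+--data-urlencode "source=$skill_source"} \
      -H 'anthropic-version: 2026-10-21' \
      -H "Authorization: Bearer $ANTHROPIC_API_KEY"
}
```

For example, `list_skills 50 custom` requests up to 50 user-created skills.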

## Headers

- `"anthropic-version": optional string`

  The version of the Claude API you want to use.

  For details, see [versioning and version history](https://platform.claude.com/docs/en/api/versioning?sdk=http).

- `"anthropic-beta": optional array of AnthropicBeta`

  Optional header that specifies the beta version or versions to use.

  - `string`

  - `"computer-use-2024-10-22"`

  - `"computer-use-2025-01-24"`

  - `"output-128k-2025-02-19"`

  - `"mcp-client-2025-04-04"`

  - `"mcp-client-2025-11-20"`

  - `"dev-full-thinking-2025-05-14"`

  - `"interleaved-thinking-2025-05-14"`

  - `"code-execution-2025-05-22"`

  - `"context-1m-2025-08-07"`

  - `"context-management-2025-06-27"`

  - `"model-context-window-exceeded-2025-08-26"`

  - `"fast-mode-2026-02-01"`

  - `"output-300k-2026-03-24"`

  - `"user-profiles-2026-03-24"`

  - `"user-profiles-2026-08-18"`

  - `"user-profiles-2026-09-04"`

  - `"advisor-tool-2026-03-01"`

  - `"managed-agents-2026-04-01"`

  - `"dreaming-2026-04-21"`

  - `"thinking-token-count-2026-05-13"`

  - `"server-side-fallback-2026-06-01"`

  - `"server-side-fallback-2026-07-01"`

  - `"fallback-credit-2026-06-01"`

  - `"fallback-credit-2026-07-01"`

  - `"agent-memory-2026-07-22"`

  - `"mid-conversation-tool-changes-2026-07-01"`

  - `"compact-2026-01-12"`

  - `"computer-use-2025-11-24"`

  - `"mcp-tunnels-2026-06-22"`

  - `"structured-outputs-2025-11-13"`

  - `"task-budgets-2026-03-13"`

  - `"thinking-display-updates-2026-08-18"`

  - `"mid-conversation-output-config-2026-07-01"`

  - `"thinking-binding-controls-2026-08-01"`

  - `"mid-conversation-system-clear-at-2026-08-21"`

  - `"compact-2026-09-04"`

  - `"inline-tools-2026-09-15"`

  - `"mcp-client-2026-09-15"`

  - `"ce-plugins-2026-09-01"`

  - `"spend-limit-reads-2026-09-26"`

  - `"telemetry-destinations-2026-08-11"`

  - `"webhooks-2026-10-07"`

  - `"admin-user-sign-out-2026-10-08"`

  - `"message-threads-2026-08-12"`

  - `"analytics-usage-cost-2026-08-24"`

  - `"experimental-claude-tag-2026-10-21"`

  - `"admin-ip-allowlist-2026-10-22"`

  - `"ce-claude-code-managed-settings-2026-10-06"`

  - `"ce-connectors-2026-09-16"`

  - `"ce-project-tags-2026-10-09"`

  - `"efs-2026-10-01"`

  - `"google-managed-data-controls-2026-09-01"`

  - `"mcp-client-2026-11-21"`

  - `"platform-efs-attestation-2026-11-05"`

  - `"resumption-2026-10-08"`

  - `"thinking-display-titles-2026-12-01"`

  - `"user-profiles-billing-2026-10-01"`

- `"anthropic-workspace-id": optional string`

  Optional header to select the Workspace for this request. The value is a Workspace ID (for example, `wrkspc_011CZkZaBF1tNoB5wlCeusgy`).

  Only needed for credentials that can act on more than one Workspace. A credential that belongs to a specific Workspace may omit it; if sent, it must match that Workspace.
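
A minimal sketch of sending the two optional headers only when they have a value. The function name `list_skills_with_headers` is hypothetical. Several betas are joined into one comma-separated `anthropic-beta` value.

```bash
# Hypothetical helper: list skills with optional workspace and beta headers.
# Usage: list_skills_with_headers WORKSPACE_ID [BETA...]
# Pass an empty string as WORKSPACE_ID to omit the workspace header.
list_skills_with_headers() {
  local workspace_id="$1"
  shift

  # Multiple betas are sent as a single comma-separated value.
  # The subshell keeps the IFS change from leaking into the caller.
  local betas
  betas=$(IFS=,; printf '%s' "$*")

  # Each ${var:+...} expansion adds its header only when the variable is non-empty.
  curl -sS https://api.anthropic.com/v1/skills \
      -H 'anthropic-version: 2026-10-21' \
      -H "Authorization: Bearer $ANTHROPIC_API_KEY" \
      ${betas:+-H "anthropic-beta: $betas"} \
      ${workspace_id:+-H "anthropic-workspace-id: $workspace_id"}
}
```

For example, `list_skills_with_headers wrkspc_011CZkZaBF1tNoB5wlCeusgy` selects that Workspace and sends no beta header.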

## Returns

- `data: array of BetaSkill`

  List of skills.

  - `type: "skill"`

    Object type.

    For Skills, this is always `"skill"`.

    default: skill

  - `id: string`

    Unique identifier for the skill.

    The format and length of IDs may change over time.

  - `created_at: string`

    ISO 8601 timestamp of when the skill was created.

    format: date-time

  - `display_name: string`

    Human-readable, single-line label for the Skill. Maximum 255 characters. Not unique.

    Always set: if omitted at creation, it is derived from the `name` field in the `SKILL.md` frontmatter.

  - `latest_version_id: string`

    ID of the newest Skill Version, which is the version that `latest` references resolve to. Always set, because a Skill holds at least one version.

  - `source: BetaSkillSource`

    Object describing where the Skill comes from. The origin is given by its `type` field.

    - `type: "custom" or "anthropic" or "anthropic_example" or "plugin"`

      Where the Skill comes from.

      Possible values:

      * `"custom"`: authored by the platform user; private to their workspace
      * `"anthropic"`: published by Anthropic; shared and read-only
      * `"anthropic_example"`: Anthropic-published sample Skill
      * `"plugin"`: resolved from an installed plugin

  - `updated_at: string`

    ISO 8601 timestamp of when the skill was last updated.

    format: date-time

- `next_page: string or null`

  Token for fetching the next page of results.

  Pass this value as the `page` parameter of the next request to get the next page. If `null`, there are no more results.
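
The `page` and `next_page` pair can be used in a loop to walk every page. A minimal sketch, assuming `jq` is installed; the function name `list_all_skill_ids` is hypothetical.

```bash
# Hypothetical helper: print the ID of every skill, one per line, across all pages.
# Assumption: jq is available for JSON parsing.
list_all_skill_ids() {
  local page="" response

  while :; do
    # The first request omits `page`; later requests send the previous token.
    # --fail makes curl exit non-zero on HTTP errors, which stops the loop.
    response=$(curl -sS --fail -G https://api.anthropic.com/v1/skills \
        --data-urlencode "limit=1000" \
        ${page:+--data-urlencode "page=$page"} \
        -H 'anthropic-version: 2026-10-21' \
        -H "Authorization: Bearer $ANTHROPIC_API_KEY") || return 1

    printf '%s\n' "$response" | jq -r '.data[].id'

    # `// empty` turns a null next_page into an empty string.
    page=$(printf '%s\n' "$response" | jq -r '.next_page // empty')
    [ -n "$page" ] || break
  done
}
```

Using the maximum `limit` keeps the number of requests low. The loop ends on a `null` token rather than on a short page, since `next_page` is the documented signal that no results remain.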

## Errors

Any method can also return the general [HTTP errors](https://platform.claude.com/docs/en/api/errors?sdk=http).

Each code below is the value of `error.details.error_code` in the response body.

- `claude_code_key_creator_not_member` (HTTP status 400)

  The API key belongs to the Claude Code workspace, and the user who created it is no longer a member of the organization or of that workspace.

- `organization_on_hold` (HTTP status 400)

  Anthropic has disabled the organization for trust and safety reasons. An organization disabled for any other reason, such as billing, does not get this code. `appeal_url`, when present, is where the organization can appeal.
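
Both errors share HTTP status 400, so a client has to branch on `error.details.error_code` to tell them apart. A minimal sketch, assuming `jq` is installed; the function name `explain_skills_error` and its messages are hypothetical.

```bash
# Hypothetical helper: read a response body on stdin and describe its error code.
# Assumption: jq is available for JSON parsing.
explain_skills_error() {
  local body code
  body=$(cat)
  code=$(printf '%s\n' "$body" | jq -r '.error.details.error_code // empty')

  case "$code" in
    claude_code_key_creator_not_member)
      echo "The creator of this API key is no longer a member."
      ;;
    organization_on_hold)
      echo "The organization is on hold."
      ;;
    *)
      # Covers general HTTP errors as well as bodies with no error code.
      echo "No endpoint-specific error code found."
      ;;
  esac
}
```

Pipe the output of a `curl` request into the function. Leave off `--fail` in that request, because it discards the error body.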

## Example

```bash
# Fetch the first page of skills with the default limit of 20.
curl https://api.anthropic.com/v1/skills \
    -H 'anthropic-version: 2026-10-21' \
    -H "Authorization: Bearer $ANTHROPIC_API_KEY"
```

### Response (200)

```json
{
  "data": [
    {
      "id": "skill_01JAbcdefghijklmnopqrstuvw",
      "created_at": "2024-10-30T23:58:27.427722Z",
      "display_name": "display_name",
      "latest_version_id": "latest_version_id",
      "source": {
        "type": "custom"
      },
      "type": "skill",
      "updated_at": "2024-10-30T23:58:27.427722Z"
    }
  ],
  "next_page": "next_page"
}
```
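
In the response, `source` is an object, so the origin is read from `source.type`. The `source` query parameter documents only `"custom"` and `"anthropic"`, so one way to select the other types is to filter the response on the client. A minimal sketch, assuming `jq` is installed; the function name `skills_with_source_type` is hypothetical.

```bash
# Hypothetical helper: read a response body on stdin and print one
# tab-separated row (id, latest_version_id, display_name) per matching skill.
# Usage: skills_with_source_type TYPE
# Assumption: jq is available for JSON parsing.
skills_with_source_type() {
  # --arg passes the shell value to jq as a string, avoiding quoting issues.
  jq -r --arg wanted "$1" '
    .data[]
    | select(.source.type == $wanted)
    | [.id, .latest_version_id, .display_name]
    | @tsv'
}
```

Piping the sample response into `skills_with_source_type custom` prints one row, while `skills_with_source_type plugin` prints nothing. Because `display_name` is not unique, use `id` to identify a skill.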

## Example (Claude Platform on AWS)

```bash
# Sign the request with AWS Signature Version 4 using credentials from the environment.
curl "https://aws-external-anthropic.${AWS_REGION}.api.aws/v1/skills" \
    -H 'anthropic-version: 2026-10-21' \
    --aws-sigv4 "aws:amz:$AWS_REGION:aws-external-anthropic" \
    --user "$AWS_ACCESS_KEY_ID:$AWS_SECRET_ACCESS_KEY" \
    -H "x-amz-security-token: $AWS_SESSION_TOKEN" \
    -H "anthropic-workspace-id: $ANTHROPIC_AWS_WORKSPACE_ID"
```

## Example (Google Cloud, Anthropic managed)

```bash
# Authenticate with an access token from Application Default Credentials.
curl "https://claude.googleapis.com/v1/projects/${ANTHROPIC_GOOGLE_CLOUD_PROJECT}/locations/global/workspaces/${ANTHROPIC_GOOGLE_CLOUD_WORKSPACE_ID}/invoke/v1/skills" \
    -H 'anthropic-version: 2026-10-21' \
    -H "Authorization: Bearer $(gcloud auth application-default print-access-token)"
```

## Example (Microsoft Foundry)

```bash
# Authenticate with the Foundry API key in the api-key header.
curl "https://${ANTHROPIC_FOUNDRY_RESOURCE}.services.ai.azure.com/anthropic/v1/skills" \
    -H 'anthropic-version: 2026-10-21' \
    -H "api-key: $ANTHROPIC_FOUNDRY_API_KEY"
```