---
title: List Slack Channels
url: https://platform.claude.com/docs/en/api/beta/organization/claude_tag/slack_channels/list
---

# List Slack Channels

**GET** `/v1/organizations/claude_tag/slack_channels`

List the Slack channels that are set up in one Slack workspace, newest first by `created_at`. A channel that is not set up is not listed: Slack holds the full list of a workspace's channels. A workspace that the organization owns only through a Slack Enterprise Grid returns 404 until it is set up.

To look up one channel by its Slack identifiers, also pass `slack_channel_id`. `data` then holds that channel, or is empty when the channel is not set up, and `limit` and `page` are ignored.

With `include_inherited=true`, each channel's `settings` holds what applies in that channel. If a settings level cannot be read, the request fails with 503 rather than resolving the settings without it. A `page` cursor resumes only a request with the same `include_inherited` value.
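
A minimal sketch of a single-channel lookup that tells these outcomes apart. The URL and headers are copied from this page's example request. The function name `find_channel` and its messages are hypothetical, and `jq` is assumed to be installed.

```bash
# Hypothetical helper. $1 = Slack workspace identifier, $2 = Slack channel identifier.
# Assumes jq is installed and ANTHROPIC_API_KEY is set.
find_channel() {
  body=$(mktemp)
  # -o writes the response body to a file; -w prints only the HTTP status.
  code=$(curl -sS -G https://api.anthropic.com/v1/organizations/claude_tag/slack_channels \
      -H 'anthropic-version: 2026-10-21' \
      -H 'anthropic-beta: experimental-claude-tag-2026-10-21' \
      -H "Authorization: Bearer $ANTHROPIC_API_KEY" \
      --data-urlencode "slack_workspace_id=$1" \
      --data-urlencode "slack_channel_id=$2" \
      -d 'include_inherited=true' \
      -o "$body" -w '%{http_code}')
  case "$code" in
    # An empty data array means the channel is not set up.
    200) jq -r '.data[0].id // "channel not set up"' "$body" ;;
    # One documented cause: a Grid-owned workspace that is not set up yet.
    404) echo 'workspace not found' ;;
    # A settings level could not be read.
    503) echo 'settings unavailable' ;;
    *) echo "unexpected status $code" ;;
  esac
  rm -f "$body"
}
```

Called as `find_channel T0123ABCD C0456EFGH`, it prints the channel's `id` when the channel is set up.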

## Query parameters

- `slack_workspace_id: string`

  The Slack workspace whose channels to list: Slack's identifier for it, as in the channel object's `slack.workspace_id`, not the workspace object's `id`.

- `include_inherited: optional boolean`

  When `true`, `settings` holds what applies in each channel once the settings levels above it are taken into account, and each member of `sources` names the level its value comes from. When `false` or omitted, `settings` holds only what each channel itself stores.

- `limit: optional number`

  Number of items to return per page, between 1 and 100. Defaults to 20.

  format: int32, maximum: 100

- `page: optional string`

  Opaque cursor from a previous response's `next_page`.

- `slack_channel_id: optional string`

  Slack's identifier for one channel of that workspace, as in the channel object's `slack.channel_id`, not the channel object's `id`. When it is set, `data` holds that channel alone, or is empty when the channel is not set up.
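
As a sketch of how `limit`, `page`, and `next_page` fit together, the loop below requests pages until `next_page` is null. The function name `list_all_channels` is hypothetical, `jq` is assumed to be installed, and the URL and headers are copied from this page's example request.

```bash
# Hypothetical helper. $1 = Slack workspace identifier.
# Prints one channel object per line. Assumes jq is installed and ANTHROPIC_API_KEY is set.
list_all_channels() {
  workspace="$1"
  page=''
  while :; do
    # The first request sends no cursor; later requests send the previous next_page.
    set --
    if [ -n "$page" ]; then
      set -- --data-urlencode "page=$page"
    fi
    # include_inherited is the same on every request, as the cursor requires.
    response=$(curl -sS --fail -G https://api.anthropic.com/v1/organizations/claude_tag/slack_channels \
        -H 'anthropic-version: 2026-10-21' \
        -H 'anthropic-beta: experimental-claude-tag-2026-10-21' \
        -H "Authorization: Bearer $ANTHROPIC_API_KEY" \
        --data-urlencode "slack_workspace_id=$workspace" \
        -d 'include_inherited=true' \
        -d 'limit=100' \
        "$@") || return 1
    printf '%s' "$response" | jq -c '.data[]'
    # next_page is null on the last page, which leaves page empty.
    page=$(printf '%s' "$response" | jq -r '.next_page // empty')
    [ -n "$page" ] || break
  done
}
```

The cursor is opaque, so the sketch URL-encodes it and passes it back unchanged.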

## Headers

- `"anthropic-version": optional string`

  The version of the Claude API you want to use.

  Read more about [versioning and our version history](https://platform.claude.com/docs/en/api/versioning?sdk=http).

- `"anthropic-beta": optional array of AnthropicBeta`

  This endpoint is in beta: requests must send `experimental-claude-tag-2026-10-21` in this header.

  - `string`

  - `"computer-use-2024-10-22"`

  - `"computer-use-2025-01-24"`

  - `"output-128k-2025-02-19"`

  - `"mcp-client-2025-04-04"`

  - `"mcp-client-2025-11-20"`

  - `"dev-full-thinking-2025-05-14"`

  - `"interleaved-thinking-2025-05-14"`

  - `"code-execution-2025-05-22"`

  - `"context-1m-2025-08-07"`

  - `"context-management-2025-06-27"`

  - `"model-context-window-exceeded-2025-08-26"`

  - `"fast-mode-2026-02-01"`

  - `"output-300k-2026-03-24"`

  - `"user-profiles-2026-03-24"`

  - `"user-profiles-2026-08-18"`

  - `"user-profiles-2026-09-04"`

  - `"advisor-tool-2026-03-01"`

  - `"managed-agents-2026-04-01"`

  - `"dreaming-2026-04-21"`

  - `"thinking-token-count-2026-05-13"`

  - `"server-side-fallback-2026-06-01"`

  - `"server-side-fallback-2026-07-01"`

  - `"fallback-credit-2026-06-01"`

  - `"fallback-credit-2026-07-01"`

  - `"agent-memory-2026-07-22"`

  - `"mid-conversation-tool-changes-2026-07-01"`

  - `"compact-2026-01-12"`

  - `"computer-use-2025-11-24"`

  - `"mcp-tunnels-2026-06-22"`

  - `"structured-outputs-2025-11-13"`

  - `"task-budgets-2026-03-13"`

  - `"thinking-display-updates-2026-08-18"`

  - `"mid-conversation-output-config-2026-07-01"`

  - `"thinking-binding-controls-2026-08-01"`

  - `"mid-conversation-system-clear-at-2026-08-21"`

  - `"compact-2026-09-04"`

  - `"inline-tools-2026-09-15"`

  - `"mcp-client-2026-09-15"`

  - `"ce-plugins-2026-09-01"`

  - `"spend-limit-reads-2026-09-26"`

  - `"telemetry-destinations-2026-08-11"`

  - `"webhooks-2026-10-07"`

  - `"admin-user-sign-out-2026-10-08"`

  - `"message-threads-2026-08-12"`

  - `"analytics-usage-cost-2026-08-24"`

  - `"experimental-claude-tag-2026-10-21"`

  - `"admin-ip-allowlist-2026-10-22"`

  - `"ce-claude-code-managed-settings-2026-10-06"`

  - `"ce-connectors-2026-09-16"`

  - `"ce-project-tags-2026-10-09"`

  - `"efs-2026-10-01"`

  - `"google-managed-data-controls-2026-09-01"`

  - `"mcp-client-2026-11-21"`

  - `"platform-efs-attestation-2026-11-05"`

  - `"resumption-2026-10-08"`

  - `"thinking-display-titles-2026-12-01"`

  - `"user-profiles-billing-2026-10-01"`
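
A small sketch of building the `anthropic-beta` header so that the required value is always present. The function name `beta_header` is hypothetical, and sending several values as one comma-separated header is an assumption not stated on this page.

```bash
# Hypothetical helper. Any arguments are extra beta names to send as well.
beta_header() {
  value='experimental-claude-tag-2026-10-21'  # required by this endpoint
  for beta in "$@"; do
    # Assumption: several beta names go in one comma-separated value.
    value="$value,$beta"
  done
  printf 'anthropic-beta: %s\n' "$value"
}

beta_header  # prints: anthropic-beta: experimental-claude-tag-2026-10-21
```

The result can be passed to curl as `-H "$(beta_header)"`.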

## Returns

- `data: array of BetaClaudeTagSlackChannel`

  Channels on this page, newest first.

  - `type: "slack_channel"`

  - `id: string`

    The channel's identifier, starting with `slch_`. It stays the same while the channel is set up, with one exception: a channel that is not configured can get a new identifier. A channel that is removed and set up again also gets a new identifier. The old identifier keeps returning 404; look the channel up by its Slack identifiers to find the new one.

  - `created_at: string`

    Time the channel was set up, by whichever route. It stays the same for as long as `id` does.

    format: date-time

  - `settings: BetaClaudeTagSettings`

    What the channel itself stores or, with `include_inherited=true`, what applies in it. `sources` names the settings level each value comes from.

    - `enabled: boolean or null`

      Whether Claude is on. The nearest settings level that sets it decides.

    - `environment_id: string or null`

      The environment Claude's sessions run in, starting with `env_`, or the identifier of a self-hosted runner pool, starting with `ccpool_`. The nearest settings level that sets it decides.

    - `guest_policy: BetaClaudeTagGuestPolicy or null`

      What Claude does in a channel while a Slack guest is in it. The nearest settings level that sets it decides.

      - `BetaClaudeTagGuestPolicyAllow object`

        Claude answers in the channel.

        - `type: "allow"`

      - `BetaClaudeTagGuestPolicyRestrict object`

        Claude does not answer in the channel.

        - `type: "restrict"`

      - `BetaClaudeTagGuestPolicyChannelOnly object`

        Claude answers with only the Bundles attached to the channel itself.

        - `type: "channel_only"`

    - `instructions: string or null`

      Instructions for Claude. Instructions add up: the text from every settings level that sets them is joined, broadest level first.

    - `model: string or null`

      The model Claude uses: a model identifier or the name of a model line. The nearest settings level that sets it decides. When none does, Claude uses the product's default model.

    - `reply_mode: BetaClaudeTagReplyMode or null`

      How Claude takes part in the channel. Only a channel stores a reply mode, and no settings level passes one on, so it is always null on a workspace. Null on a channel means the channel stores none yet: Claude then follows the reply mode chosen in Slack or, if none was chosen, `automatic`. A stored reply mode can be changed but never cleared.

      - `BetaClaudeTagReplyModeAutomatic object`

        Claude reads along and joins in when it can help, and pauses on its own in quiet or busy channels.

        - `type: "automatic"`

      - `BetaClaudeTagReplyModeMentionOnly object`

        Claude replies only when it is @-mentioned.

        - `type: "mention_only"`

      - `BetaClaudeTagReplyModeAlwaysAwake object`

        Like `automatic`, but Claude never pauses on its own. Available where it is enabled for the channel.

        - `type: "always_awake"`

      - `BetaClaudeTagReplyModeThread object`

        Every new top-level message in the channel gets its own reply from Claude, in a thread under it. Available where it is enabled for the channel, and only once Claude has been used in the channel.

        - `type: "thread"`

  - `slack: BetaClaudeTagSlackChannelIdentifiers`

    Slack's own identifiers for the channel.

    - `channel_id: string`

      Slack's identifier for the channel, starting with `C` or `G`, such as `C0456EFGH`.

      minLength: 2, maxLength: 32

    - `workspace_id: string`

      Slack's identifier for the workspace the channel is in, starting with `T`, such as `T0123ABCD`.

      minLength: 2, maxLength: 32

  - `sources: BetaClaudeTagSettingSources`

    For each setting, the settings level its value in `settings` comes from.

    - `enabled: BetaClaudeTagSettingSource or null`

      The settings level `enabled` comes from.

      - `BetaClaudeTagSlackChannelSettingSource object`

        The value comes from the addressed Slack channel itself.

        - `type: "slack_channel"`

        - `slack_channel_id: string`

          The channel's identifier, starting with `slch_`. Unlike the query parameter of the same name, it is not Slack's identifier.

      - `BetaClaudeTagSlackWorkspaceSettingSource object`

        The value comes from a Slack workspace of the organization.

        - `type: "slack_workspace"`

        - `slack_workspace_id: string`

          The workspace's identifier, starting with `slws_`. Unlike the query parameter of the same name, it is not Slack's identifier.

      - `BetaClaudeTagSlackParentChannelSettingSource object`

        The value comes from the channel that a code channel was started from. A parent channel contributes `instructions` and `environment_id` only.

        - `type: "slack_parent_channel"`

        - `slack_channel_id: string`

          The parent channel's identifier, starting with `slch_`.

      - `BetaClaudeTagSlackDefaultSettingSource object`

        The value comes from the organization's Slack defaults, which have no identifier.

        - `type: "slack_default"`

      - `BetaClaudeTagDefaultSettingSource object`

        No settings level sets a value, and the built-in default applies.

        - `type: "default"`

      - `BetaClaudeTagSlackGridChannelSettingSource object`

        The value comes from the addressed channel as it is set up under another workspace of its Enterprise Grid: a channel shared across the Grid keeps one Slack channel identifier in every workspace that sees it.

        - `type: "slack_grid_channel"`

        - `slack: BetaClaudeTagSlackChannelIdentifiers`

          Slack's own identifiers for the channel under that other workspace.

    - `environment_id: BetaClaudeTagSettingSource or null`

      The settings level `environment_id` comes from.

    - `guest_policy: BetaClaudeTagSettingSource or null`

      The settings level `guest_policy` comes from.

    - `instructions: array of BetaClaudeTagSettingSource`

      Every settings level that contributes text to `instructions`, broadest first, in the order their text is joined. Empty when none does.

      - `BetaClaudeTagSlackChannelSettingSource object`

        The value comes from the addressed Slack channel itself.

      - `BetaClaudeTagSlackWorkspaceSettingSource object`

        The value comes from a Slack workspace of the organization.

      - `BetaClaudeTagSlackParentChannelSettingSource object`

        The value comes from the channel that a code channel was started from. A parent channel contributes `instructions` and `environment_id` only.

      - `BetaClaudeTagSlackDefaultSettingSource object`

        The value comes from the organization's Slack defaults, which have no identifier.

      - `BetaClaudeTagDefaultSettingSource object`

        No settings level sets a value, and the built-in default applies.

      - `BetaClaudeTagSlackGridChannelSettingSource object`

        The value comes from the addressed channel as it is set up under another workspace of its Enterprise Grid: a channel shared across the Grid keeps one Slack channel identifier in every workspace that sees it.

    - `model: BetaClaudeTagSettingSource or null`

      The settings level `model` comes from.

    - `reply_mode: BetaClaudeTagSettingSource or null`

      The settings level `reply_mode` comes from: the channel, when it stores one. With `include_inherited=true` and no stored mode, it is `default`.

  - `updated_at: string`

    Time Claude Tag's record of the channel last changed. It advances on every change to a setting, and can also advance when data that no response includes changes. A later value therefore means the channel should be read again, not necessarily that a setting changed. Attaching or detaching a Bundle does not by itself advance it.

    format: date-time

- `next_page: string or null`

  Cursor for the next page. Null on the last page.
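
The `settings` fields follow three different rules: the nearest level decides, the text of all levels is joined, or (for `reply_mode`) nothing is inherited. The sketch below models those rules locally to illustrate them; it is not the service's implementation. The function names and sample values are hypothetical, and an empty string stands in for null.

```bash
# Hypothetical model of "the nearest settings level that sets it decides".
# Arguments run nearest first; an empty string stands in for null.
nearest_value() {
  for value in "$@"; do
    if [ -n "$value" ]; then
      printf '%s\n' "$value"
      return 0
    fi
  done
  return 1  # no level sets a value, so the built-in default would apply
}

# Hypothetical model of instructions adding up. Arguments run broadest first.
# This helper prints the pieces in the order they are joined, one per line.
join_instructions() {
  for text in "$@"; do
    if [ -n "$text" ]; then
      printf '%s\n' "$text"
    fi
  done
}

# Hypothetical model of the reply mode in effect.
# $1 = mode stored on the channel, $2 = mode chosen in Slack.
effective_reply_mode() {
  printf '%s\n' "${1:-${2:-automatic}}"
}

nearest_value '' 'false' 'true'   # prints: false
join_instructions 'Be brief.' '' 'Use threads.'
effective_reply_mode '' ''        # prints: automatic
```

In practice, `include_inherited=true` returns the resolved `settings`, so a client does not need to repeat the first two rules itself.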

## Errors

Any method can also return the general [HTTP errors](https://platform.claude.com/docs/en/api/errors?sdk=http).

Each code below is the value of `error.details.error_code` in the response body.

- `api_key_scope_missing` (HTTP status 403)

  The API key lacks the scope the request needs: `read:claude_tag` for a read, `write:claude_tag` for a change.

- `claude_tag_writes_not_enabled` (HTTP status 403)

  Changes through the Claude Tag API are not enabled for the organization.

- `compliance_configuration_restricted` (HTTP status 403)

  The organization's compliance configuration does not let Claude Tag store anything new.

- `organization_level_scoped_api_key_required` (HTTP status 403)

  The credential is not a scoped API key that is bound at the organization level.
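
All four codes share HTTP status 403, so the status alone does not identify the cause. A minimal sketch of branching on `error.details.error_code` instead; the function names and message wording are hypothetical, and `jq` is assumed to be installed.

```bash
# Hypothetical helper: turns an error code into a short message.
describe_error_code() {
  case "$1" in
    api_key_scope_missing)
      echo 'API key lacks the required scope' ;;
    claude_tag_writes_not_enabled)
      echo 'changes are not enabled for the organization' ;;
    compliance_configuration_restricted)
      echo 'compliance configuration blocks new storage' ;;
    organization_level_scoped_api_key_required)
      echo 'use a scoped API key bound at the organization level' ;;
    *)
      echo 'general HTTP error' ;;  # no code, or one not listed on this page
  esac
}

# Hypothetical helper: reads an error response body on stdin. Assumes jq is installed.
explain_error() {
  describe_error_code "$(jq -r '.error.details.error_code // empty')"
}
```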

## Example

```bash
curl -G https://api.anthropic.com/v1/organizations/claude_tag/slack_channels \
    -H 'anthropic-version: 2026-10-21' \
    -H 'anthropic-beta: experimental-claude-tag-2026-10-21' \
    -H "Authorization: Bearer $ANTHROPIC_API_KEY" \
    -d 'slack_workspace_id=slack_workspace_id'
```

### Response (200)

```json
{
  "data": [
    {
      "id": "id",
      "created_at": "2019-12-27T18:11:19.117Z",
      "settings": {
        "enabled": true,
        "environment_id": "environment_id",
        "guest_policy": {
          "type": "allow"
        },
        "instructions": "instructions",
        "model": "model",
        "reply_mode": {
          "type": "automatic"
        }
      },
      "slack": {
        "channel_id": "C0456EFGH",
        "workspace_id": "T0123ABCD"
      },
      "sources": {
        "enabled": {
          "slack_channel_id": "slack_channel_id",
          "type": "slack_channel"
        },
        "environment_id": {
          "slack_channel_id": "slack_channel_id",
          "type": "slack_channel"
        },
        "guest_policy": {
          "slack_channel_id": "slack_channel_id",
          "type": "slack_channel"
        },
        "instructions": [
          {
            "slack_channel_id": "slack_channel_id",
            "type": "slack_channel"
          }
        ],
        "model": {
          "slack_channel_id": "slack_channel_id",
          "type": "slack_channel"
        },
        "reply_mode": {
          "slack_channel_id": "slack_channel_id",
          "type": "slack_channel"
        }
      },
      "type": "slack_channel",
      "updated_at": "2019-12-27T18:11:19.117Z"
    }
  ],
  "next_page": "next_page"
}
```
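
One way to read a response like this is to list, for each channel, the level every setting comes from. In `sources`, `instructions` is an array while the other members are single objects or null, so the sketch handles both shapes. The function name `summarize_sources`, the `+` separator, and the `none` label are hypothetical choices, and `jq` is assumed to be installed.

```bash
# Hypothetical helper: reads a response body on stdin and prints one
# tab-separated line per setting: Slack channel identifier, setting, source type.
# Assumes jq is installed.
summarize_sources() {
  jq -r '
    .data[]
    | .slack.channel_id as $channel
    | .sources
    | to_entries[]
    | [ $channel,
        .key,
        (if (.value | type) == "array"
         then (.value | map(.type) | join("+"))
         else (.value.type // "none")
         end) ]
    | @tsv'
}
```

For the sample response, this prints six lines for `C0456EFGH`, each with the source type `slack_channel`.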