---
title: List Slack Workspaces
url: https://platform.claude.com/docs/en/api/beta/organization/claude_tag/slack_workspaces/list
---

# List Slack Workspaces

**GET** `/v1/organizations/claude_tag/slack_workspaces`

List the Slack workspaces that the organization owns and has set up, newest first by `created_at`.

Pass `slack_workspace_id` to look up one workspace by its Slack identifier: `data` then holds that workspace, or is empty when it is not set up. However, a workspace of a Slack Enterprise Grid that the organization has connected returns 404 until it is set up.

With `include_inherited=true`, each workspace's `settings` holds the values that apply in it, and the request fails with 503 rather than resolving against a settings level that could not be read. A `page` cursor resumes only a request that uses the same `include_inherited` value.
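
The following is a minimal sketch of a single-workspace lookup that separates the 200, 404, and 503 outcomes. The function name `lookup_workspace`, its return codes, and its messages are hypothetical; the URL and headers come from this page.

```bash
# Hypothetical helper: look up one workspace by its Slack ID (starts with T).
# Prints the body on 200; otherwise prints a message and returns non-zero.
lookup_workspace() {
  # -G sends the --data-urlencode values as the query string of a GET request.
  # -w appends the HTTP status code on its own line after the body.
  response=$(curl -sS -G -w '\n%{http_code}' \
    https://api.anthropic.com/v1/organizations/claude_tag/slack_workspaces \
    --data-urlencode "slack_workspace_id=$1" \
    --data-urlencode 'include_inherited=true' \
    -H 'anthropic-version: 2026-10-21' \
    -H 'anthropic-beta: experimental-claude-tag-2026-10-21' \
    -H "Authorization: Bearer $ANTHROPIC_API_KEY")
  http_code=$(printf '%s\n' "$response" | tail -n 1)

  # The return codes 1, 2, and 3 are arbitrary choices for this sketch.
  case "$http_code" in
    200) printf '%s\n' "$response" | sed '$d' ;; # drop the status line
    404) echo 'Not found; a Grid workspace may not be set up yet' >&2; return 2 ;;
    503) echo 'Unavailable; a settings level may be unreadable' >&2; return 3 ;;
    *) echo "Unexpected status: $http_code" >&2; return 1 ;;
  esac
}
```

Call it as `lookup_workspace T0123ABCD`. A successful call can still print an empty `data` array, so check its contents before using the result.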

## Query parameters

- `include_inherited: optional boolean`

  When `true`, `settings` holds the values that apply in each workspace once the organization's Slack defaults are taken into account, and every member of `sources` names the settings level a value comes from. When `false` or omitted, `settings` holds only what each workspace itself stores.

- `limit: optional number`

  Number of items to return per page, between 1 and 100. Defaults to 20.

  format: int32, maximum: 100

- `page: optional string`

  Opaque cursor from a previous response's `next_page`.

- `slack_workspace_id: optional string`

  Slack's identifier for one workspace: the workspace object's `slack.workspace_id`, not its `id`. When set, `data` holds that workspace alone, or is empty when the workspace is not set up.
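
The `limit`, `page`, and `include_inherited` parameters can be combined to walk every page, as in this sketch. The function name `list_all_workspaces` is hypothetical, and `jq` reads the cursor from each response.

```bash
# Hypothetical helper: print the JSON body of every page, in order.
# The optional first argument is the include_inherited value (true or false).
list_all_workspaces() {
  include_inherited=${1:-false} # fixed for the whole walk so cursors stay valid
  page=''
  while :; do
    # Reuse the positional parameters to add the cursor only when one exists.
    if [ -n "$page" ]; then set -- --data-urlencode "page=$page"; else set --; fi

    # -f makes curl exit non-zero on HTTP errors, which ends the loop.
    body=$(curl -fsS -G \
      https://api.anthropic.com/v1/organizations/claude_tag/slack_workspaces \
      --data-urlencode 'limit=100' \
      --data-urlencode "include_inherited=$include_inherited" \
      "$@" \
      -H 'anthropic-version: 2026-10-21' \
      -H 'anthropic-beta: experimental-claude-tag-2026-10-21' \
      -H "Authorization: Bearer $ANTHROPIC_API_KEY") || return 1
    printf '%s\n' "$body"

    # next_page is null on the last page, so page becomes empty.
    page=$(printf '%s\n' "$body" | jq -r '.next_page // empty')
    [ -n "$page" ] || break
  done
}
```

For example, `list_all_workspaces true` requests resolved settings on every page. The cursor is passed through `--data-urlencode` because it is opaque and its characters should not be assumed to be URL-safe.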

## Headers

- `"anthropic-version": optional string`

  The version of the Claude API you want to use.

  For details and the version history, see [API versioning](https://platform.claude.com/docs/en/api/versioning?sdk=http).

- `"anthropic-beta": optional array of AnthropicBeta`

  Although the header's type is optional, this endpoint is in beta, so requests must include `experimental-claude-tag-2026-10-21` in it.

  - `string`

  - `"computer-use-2024-10-22"`

  - `"computer-use-2025-01-24"`

  - `"output-128k-2025-02-19"`

  - `"mcp-client-2025-04-04"`

  - `"mcp-client-2025-11-20"`

  - `"dev-full-thinking-2025-05-14"`

  - `"interleaved-thinking-2025-05-14"`

  - `"code-execution-2025-05-22"`

  - `"context-1m-2025-08-07"`

  - `"context-management-2025-06-27"`

  - `"model-context-window-exceeded-2025-08-26"`

  - `"fast-mode-2026-02-01"`

  - `"output-300k-2026-03-24"`

  - `"user-profiles-2026-03-24"`

  - `"user-profiles-2026-08-18"`

  - `"user-profiles-2026-09-04"`

  - `"advisor-tool-2026-03-01"`

  - `"managed-agents-2026-04-01"`

  - `"dreaming-2026-04-21"`

  - `"thinking-token-count-2026-05-13"`

  - `"server-side-fallback-2026-06-01"`

  - `"server-side-fallback-2026-07-01"`

  - `"fallback-credit-2026-06-01"`

  - `"fallback-credit-2026-07-01"`

  - `"agent-memory-2026-07-22"`

  - `"mid-conversation-tool-changes-2026-07-01"`

  - `"compact-2026-01-12"`

  - `"computer-use-2025-11-24"`

  - `"mcp-tunnels-2026-06-22"`

  - `"structured-outputs-2025-11-13"`

  - `"task-budgets-2026-03-13"`

  - `"thinking-display-updates-2026-08-18"`

  - `"mid-conversation-output-config-2026-07-01"`

  - `"thinking-binding-controls-2026-08-01"`

  - `"mid-conversation-system-clear-at-2026-08-21"`

  - `"compact-2026-09-04"`

  - `"inline-tools-2026-09-15"`

  - `"mcp-client-2026-09-15"`

  - `"ce-plugins-2026-09-01"`

  - `"spend-limit-reads-2026-09-26"`

  - `"telemetry-destinations-2026-08-11"`

  - `"webhooks-2026-10-07"`

  - `"admin-user-sign-out-2026-10-08"`

  - `"message-threads-2026-08-12"`

  - `"analytics-usage-cost-2026-08-24"`

  - `"experimental-claude-tag-2026-10-21"`

  - `"admin-ip-allowlist-2026-10-22"`

  - `"ce-claude-code-managed-settings-2026-10-06"`

  - `"ce-connectors-2026-09-16"`

  - `"ce-project-tags-2026-10-09"`

  - `"efs-2026-10-01"`

  - `"google-managed-data-controls-2026-09-01"`

  - `"mcp-client-2026-11-21"`

  - `"platform-efs-attestation-2026-11-05"`

  - `"resumption-2026-10-08"`

  - `"thinking-display-titles-2026-12-01"`

  - `"user-profiles-billing-2026-10-01"`

## Returns

- `data: array of BetaClaudeTagSlackWorkspace`

  Workspaces on this page, newest first.

  - `type: "slack_workspace"`

  - `id: string`

    The workspace's identifier, starting with `slws_`. It does not change while the workspace stays set up. A workspace that is removed and set up again gets a new `id`, and the old one keeps returning 404; look up the workspace by its Slack identifier to get the new `id`.

  - `created_at: string`

    Time the workspace was set up, regardless of how it was set up. It changes only when `id` changes.

    format: date-time

  - `settings: BetaClaudeTagSettings`

    What the workspace itself stores or, with `include_inherited=true`, the values that apply in it. `sources` names the level each value comes from.

    - `enabled: boolean or null`

      Whether Claude is on. The nearest settings level that sets it decides.

    - `environment_id: string or null`

      The environment Claude's sessions run in, starting with `env_`, or the identifier of a self-hosted runner pool, starting with `ccpool_`. The nearest settings level that sets it decides.

    - `guest_policy: BetaClaudeTagGuestPolicy or null`

      What Claude does in a channel while a Slack guest is in it. The nearest settings level that sets it decides.

      - `BetaClaudeTagGuestPolicyAllow object`

        Claude answers in the channel.

        - `type: "allow"`

      - `BetaClaudeTagGuestPolicyRestrict object`

        Claude does not answer in the channel.

        - `type: "restrict"`

      - `BetaClaudeTagGuestPolicyChannelOnly object`

        Claude answers with only the Bundles attached to the channel itself.

        - `type: "channel_only"`

    - `instructions: string or null`

      Instructions for Claude. Instructions accumulate: the text from every settings level that sets them is joined, broadest level first.

    - `model: string or null`

      The model Claude uses: a model identifier or the name of a model line. The nearest settings level that sets it decides. When none does, Claude uses the product's default model.

    - `reply_mode: BetaClaudeTagReplyMode or null`

      How Claude takes part in a channel. Only a channel stores a reply mode, and no settings level passes one on, so it is always null on a workspace. On a channel, null means no reply mode is stored yet: Claude then follows the reply mode chosen in Slack if there is one, and `automatic` otherwise. A stored reply mode can be changed but never cleared.

      - `BetaClaudeTagReplyModeAutomatic object`

        Claude reads along and joins in when it can help, and pauses on its own in quiet or busy channels.

        - `type: "automatic"`

      - `BetaClaudeTagReplyModeMentionOnly object`

        Claude replies only when it is @-mentioned.

        - `type: "mention_only"`

      - `BetaClaudeTagReplyModeAlwaysAwake object`

        Like `automatic`, but Claude never pauses on its own. Available where it is enabled for the channel.

        - `type: "always_awake"`

      - `BetaClaudeTagReplyModeThread object`

        Every new top-level message in the channel gets its own reply from Claude, in a thread under it. Available where it is enabled for the channel, and only once Claude has been used in the channel.

        - `type: "thread"`

  - `slack: BetaClaudeTagSlackWorkspaceIdentifiers`

    Slack's own identifier for the workspace.

    - `workspace_id: string`

      Slack's identifier for the workspace, starting with `T`, such as `T0123ABCD`.

  - `sources: BetaClaudeTagSettingSources`

    For each setting, the settings level its value in `settings` comes from.

    - `enabled: BetaClaudeTagSettingSource or null`

      The settings level `enabled` comes from.

      - `BetaClaudeTagSlackChannelSettingSource object`

        The value comes from the addressed Slack channel itself.

        - `type: "slack_channel"`

        - `slack_channel_id: string`

          The channel's identifier, starting with `slch_`.

      - `BetaClaudeTagSlackWorkspaceSettingSource object`

        The value comes from a Slack workspace of the organization.

        - `type: "slack_workspace"`

        - `slack_workspace_id: string`

          The workspace's identifier, starting with `slws_`.

      - `BetaClaudeTagSlackParentChannelSettingSource object`

        The value comes from the channel that a code channel was started from. A parent channel contributes `instructions` and `environment_id` only.

        - `type: "slack_parent_channel"`

        - `slack_channel_id: string`

          The parent channel's identifier, starting with `slch_`.

      - `BetaClaudeTagSlackDefaultSettingSource object`

        The value comes from the organization's Slack defaults, which have no identifier.

        - `type: "slack_default"`

      - `BetaClaudeTagDefaultSettingSource object`

        No settings level sets a value, and the built-in default applies.

        - `type: "default"`

      - `BetaClaudeTagSlackGridChannelSettingSource object`

        The value comes from the addressed channel as it is set up under another workspace of its Enterprise Grid: a channel shared across the Grid keeps one Slack channel identifier in every workspace that sees it.

        - `type: "slack_grid_channel"`

        - `slack: BetaClaudeTagSlackChannelIdentifiers`

          Slack's own identifiers for the channel under that other workspace.

          - `channel_id: string`

            Slack's identifier for the channel, starting with `C` or `G`, such as `C0456EFGH`.

            minLength: 2, maxLength: 32

          - `workspace_id: string`

            Slack's identifier for the workspace the channel is in, starting with `T`, such as `T0123ABCD`.

            minLength: 2, maxLength: 32

    - `environment_id: BetaClaudeTagSettingSource or null`

      The settings level `environment_id` comes from.

    - `guest_policy: BetaClaudeTagSettingSource or null`

      The settings level `guest_policy` comes from.

    - `instructions: array of BetaClaudeTagSettingSource`

      Every settings level that contributes text to `instructions`, broadest first, in the order their text is joined. Empty when none does.

      - `BetaClaudeTagSlackChannelSettingSource object`

        The value comes from the addressed Slack channel itself.

      - `BetaClaudeTagSlackWorkspaceSettingSource object`

        The value comes from a Slack workspace of the organization.

      - `BetaClaudeTagSlackParentChannelSettingSource object`

        The value comes from the channel that a code channel was started from. A parent channel contributes `instructions` and `environment_id` only.

      - `BetaClaudeTagSlackDefaultSettingSource object`

        The value comes from the organization's Slack defaults, which have no identifier.

      - `BetaClaudeTagDefaultSettingSource object`

        No settings level sets a value, and the built-in default applies.

      - `BetaClaudeTagSlackGridChannelSettingSource object`

        The value comes from the addressed channel as it is set up under another workspace of its Enterprise Grid: a channel shared across the Grid keeps one Slack channel identifier in every workspace that sees it.

    - `model: BetaClaudeTagSettingSource or null`

      The settings level `model` comes from.

    - `reply_mode: BetaClaudeTagSettingSource or null`

      The settings level `reply_mode` comes from: the channel, when it stores one. With `include_inherited=true` and no stored reply mode, the source is `default`.

  - `updated_at: string`

    Time Claude Tag's record of the workspace last changed. It advances on every change to a setting, and can also advance when data that no response includes changes. Treat a later value as a signal to read the workspace again, not as proof that a setting changed. Attaching or detaching a Bundle does not by itself advance it.

    format: date-time

- `next_page: string or null`

  Cursor for the next page. Null on the last page.
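
The resolution rule for `enabled`, `environment_id`, `guest_policy`, and `model` in `settings` (the nearest level that sets a value decides) can be modeled locally. This is an illustration only, since the API performs the resolution when `include_inherited=true`. The function name, the `level=value` argument format, and the sample values are the example's own.

```bash
# Hypothetical model of "nearest level decides". Arguments are level=value
# pairs, nearest first; an empty value stands for a level that sets nothing.
resolve_nearest() {
  for pair in "$@"; do
    if [ -n "${pair#*=}" ]; then
      printf '%s from %s\n' "${pair#*=}" "${pair%%=*}"
      return 0
    fi
  done
  echo 'built-in value from default' # no level sets a value
}

resolve_nearest slack_workspace=false slack_default=true
# false from slack_workspace
resolve_nearest slack_workspace= slack_default=env_example
# env_example from slack_default
```

The first call shows why null and `false` differ for `enabled`: a stored `false` overrides a broader level, while null defers to it.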

## Errors

Any method can also return the general [HTTP errors](https://platform.claude.com/docs/en/api/errors?sdk=http).

Each code below is the value of `error.details.error_code` in the response body.

- `api_key_scope_missing` (HTTP status 403)

  The API key lacks the scope the request needs: `read:claude_tag` for a read, `write:claude_tag` for a change.

- `claude_tag_writes_not_enabled` (HTTP status 403)

  Changes through the Claude Tag API are not enabled for the organization.

- `compliance_configuration_restricted` (HTTP status 403)

  The organization's compliance configuration does not let Claude Tag store anything new.

- `organization_level_scoped_api_key_required` (HTTP status 403)

  The credential is not a scoped API key bound at the organization level.
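
All four codes share HTTP status 403, so a client has to read `error.details.error_code` to tell them apart. In this sketch the name `explain_error` and its messages are hypothetical, the sample body is trimmed to the one documented path, and the `sed` match assumes `error_code` appears once in the body.

```bash
# Hypothetical helper: read an error body on stdin and print a short hint.
explain_error() {
  # Assumption: "error_code" appears once, as a plain string.
  code=$(sed -n 's/.*"error_code": *"\([^"]*\)".*/\1/p')
  case "$code" in
    api_key_scope_missing)
      echo 'Use a key with read:claude_tag to list workspaces' ;;
    claude_tag_writes_not_enabled)
      echo 'Changes through the Claude Tag API are not enabled' ;;
    compliance_configuration_restricted)
      echo 'Compliance configuration blocks storing new data' ;;
    organization_level_scoped_api_key_required)
      echo 'Use a scoped API key bound at the organization level' ;;
    *)
      echo 'No listed code; see the general HTTP errors' ;;
  esac
}

# Sample body trimmed to error.details.error_code for illustration.
echo '{"error": {"details": {"error_code": "api_key_scope_missing"}}}' | explain_error
# Use a key with read:claude_tag to list workspaces
```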

## Example

```bash
curl https://api.anthropic.com/v1/organizations/claude_tag/slack_workspaces \
    -H 'anthropic-version: 2026-10-21' \
    -H 'anthropic-beta: experimental-claude-tag-2026-10-21' \
    -H "Authorization: Bearer $ANTHROPIC_API_KEY"
```

### Response (200)

```json
{
  "data": [
    {
      "id": "id",
      "created_at": "2019-12-27T18:11:19.117Z",
      "settings": {
        "enabled": true,
        "environment_id": "environment_id",
        "guest_policy": {
          "type": "allow"
        },
        "instructions": "instructions",
        "model": "model",
        "reply_mode": {
          "type": "automatic"
        }
      },
      "slack": {
        "workspace_id": "workspace_id"
      },
      "sources": {
        "enabled": {
          "slack_channel_id": "slack_channel_id",
          "type": "slack_channel"
        },
        "environment_id": {
          "slack_channel_id": "slack_channel_id",
          "type": "slack_channel"
        },
        "guest_policy": {
          "slack_channel_id": "slack_channel_id",
          "type": "slack_channel"
        },
        "instructions": [
          {
            "slack_channel_id": "slack_channel_id",
            "type": "slack_channel"
          }
        ],
        "model": {
          "slack_channel_id": "slack_channel_id",
          "type": "slack_channel"
        },
        "reply_mode": {
          "slack_channel_id": "slack_channel_id",
          "type": "slack_channel"
        }
      },
      "type": "slack_workspace",
      "updated_at": "2019-12-27T18:11:19.117Z"
    }
  ],
  "next_page": "next_page"
}
```