---
title: List Spend Limit Increase Requests
url: https://platform.claude.com/docs/en/api/beta/organization/spend_limits/increase_requests/list
---

# List Spend Limit Increase Requests

**GET** `/v1/organizations/spend_limit_increase_requests`

List spend limit increase requests, most recent first.

Pending requests include a live `spend_summary` for the requester.
Requests whose requester is no longer a member are excluded.

## Query parameters

- `"actor_ids[]": optional array of string`

  Filter by requester, as `user_...` tagged IDs.

- `limit: optional number`

  Maximum number of requests to return per page.

  default: 20, minimum: 1, maximum: 1000

- `page: optional string`

  Opaque cursor from a previous response's `next_page`.

- `"status[]": optional array of BetaSpendLimitIncreaseRequestStatus`

  Filter by status. Omit to return all.

  - `"approved"`

  - `"denied"`

  - `"pending"`
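
The array filters can be combined in one call. The following is a minimal sketch that lists pending requests from specific users. It assumes each `[]` parameter is repeated once per value, and it reuses the headers from this page's example request. The function name `list_pending_requests` is hypothetical.

```bash
# Hypothetical helper: list pending requests from the given user IDs.
# Assumption: array parameters are sent by repeating the key once per value.
list_pending_requests() {
  local args=(--data-urlencode 'status[]=pending' --data-urlencode 'limit=100')
  local user_id
  for user_id in "$@"; do
    args+=(--data-urlencode "actor_ids[]=${user_id}")
  done

  # --get appends the encoded pairs to the URL as a query string.
  curl --silent --show-error --fail --get \
      https://api.anthropic.com/v1/organizations/spend_limit_increase_requests \
      -H 'anthropic-version: 2026-10-21' \
      -H "Authorization: Bearer $ANTHROPIC_API_KEY" \
      "${args[@]}"
}
```

For example, `list_pending_requests user_01WxYzAbCdEfGhJkMnPqRsTu` filters to one requester. Calling it with no arguments sends only the status filter and the page size.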

## Headers

- `"anthropic-version": optional string`

  The version of the Claude API you want to use.

  Read more about [versioning and our version history](https://platform.claude.com/docs/en/api/versioning?sdk=http).

## Returns

- `data: array of BetaSpendLimitIncreaseRequest`

  - `type: "spend_limit_increase_request"`

    default: spend_limit_increase_request

  - `id: string`

  - `actor: BetaSpendLimitIncreaseRequestActor`

    Who submitted the increase request.

    - `BetaSpendLimitUserActor object`

      A user within the organization. `name` and `email_address` are
      null when the underlying account is unavailable or has been deleted;
      `deleted` is true only for deleted accounts.

      - `type: "user_actor"`

        Actor type. Always `user_actor`.

        default: user_actor

      - `deleted: boolean`

        True only when the underlying account has been deleted.

        default: false

      - `email_address: string or null`

        The user's email address. Null when the account is unavailable or has been deleted.

      - `name: string or null`

        The user's current display name. Null when the account is unavailable, has been deleted, or has no name set.

      - `user_id: string`

        Tagged ID of the user.

    - `BetaSpendLimitScopedAPIKeyActor object`

      A scoped Admin API key acting on behalf of the organization.

      - `type: "scoped_api_key_actor"`

        default: scoped_api_key_actor

      - `scoped_api_key_id: string`

  - `created_at: string`

    format: date-time

  - `period: BetaSpendLimitPeriod`

    - `"daily"`

    - `"monthly"`

    - `"weekly"`

  - `resolution: BetaSpendLimitIncreaseRequestResolution or null`

    How the request was resolved, or `null` while it is pending.

    - `BetaSpendLimitIncreaseRequestDecisionResolution object`

      The request was resolved in some way other than automatic approval: an
      approve or deny call to this API, an admin's action in claude.ai, or an
      action by Anthropic.

      - `type: "decision"`

        Always `decision` for this variant.

        default: decision

    - `BetaSpendLimitIncreaseRequestAutoApprovalResolution object`

      The request was approved automatically under the organization's
      auto-approval setting. The member's per-user limit for the request's
      `period` was raised by a fixed amount for the rest of that period. While
      the raise is in place, that limit's `auto_raise` field gives the time at
      which the raise expires.

      - `type: "auto_approval"`

        Always `auto_approval` for this variant.

        default: auto_approval

      - `amount: string`

        The per-user limit the approval set, as a non-negative integer decimal string in the minor unit of `currency`.

      - `currency: string`

        ISO 4217 code of the currency of `amount` and `increase_amount`.

      - `increase_amount: string`

        The amount the approval added to the limit that was blocking the member, as a non-negative integer decimal string in the minor unit of `currency`.

  - `resolved_at: string or null`

    format: date-time

  - `resolved_by: BetaSpendLimitIncreaseRequestResolvedBy or null`

    Who approved or denied the increase request.

    - `BetaSpendLimitUserActor object`

      A user within the organization. `name` and `email_address` are
      null when the underlying account is unavailable or has been deleted;
      `deleted` is true only for deleted accounts.

    - `BetaSpendLimitScopedAPIKeyActor object`

      A scoped Admin API key acting on behalf of the organization.

  - `spend_summary: BetaSpendSummary or null`

    The requester's row from the per-member effective-limit report (`GET /spend_limits/effective`). Pending requests include a live value.

    - `actor: BetaSpendLimitUserActor or BetaSpendLimitScopedAPIKeyActor`

      - `BetaSpendLimitUserActor object`

        A user within the organization. `name` and `email_address` are
        null when the underlying account is unavailable or has been deleted;
        `deleted` is true only for deleted accounts.

      - `BetaSpendLimitScopedAPIKeyActor object`

        A scoped Admin API key acting on behalf of the organization.

    - `amount: string or null`

      Effective limit amount, as a non-negative integer decimal string in the minor unit of `currency` (cents for USD). `null` means no limit applies for this row's `period`. Each period resolves independently, so another period may still cap this member.

    - `auto_raise: BetaSpendLimitAutoRaise or null`

      The `auto_raise` of the limit that `spend_limit_id` identifies: `null` unless `source` is the member's own per-user limit (type `user`) and that limit has an automatic raise.

      - `expires_at: string`

        RFC 3339 datetime at which the raise expires: the start of the limit's next period. The revert is not immediate. The limit keeps the raised amount until Anthropic reverts it, so this timestamp can be in the past.

        format: date-time

      - `reverts_to: BetaSpendLimitAutoRaiseRevertsTo`

        What the revert does: restore the member's earlier per-user amount, or remove this limit so an inherited one applies again.

        - `BetaSpendLimitAutoRaiseRevertsToAmount object`

          The member had a per-user limit before the raise. The revert restores
          this amount.

          - `type: "amount"`

            Always `amount` for this variant.

            default: amount

          - `amount: string`

            The per-user limit the member had before the raise, as a non-negative integer decimal string in the minor unit of the limit's `currency`.

        - `BetaSpendLimitAutoRaiseRevertsToInherited object`

          The member had no per-user limit for this period before the raise. The
          revert removes this limit, and any inherited limit applies again.

          - `type: "inherited"`

            Always `inherited` for this variant.

            default: inherited

      - `spend_limit_increase_request_id: string`

        Tagged ID (`slir_...`) of the spend limit increase request whose automatic approval set this limit.

    - `currency: string`

      ISO 4217 code of the organization's billing currency; the unit for `amount` and `period_to_date_spend`.

    - `period: BetaSpendLimitPeriod`

      Period this row's effective limit and spend are reported for.

    - `period_to_date_spend: string`

      The member's spend so far in the current period, as a non-negative decimal string in the minor unit of `currency` (cents for USD). Metered usage is not rounded to whole cents, so the value may carry up to three decimal places (e.g. `"12050.5"`). Reported as `"0"` when the spend reading is temporarily unavailable.

    - `scope: BetaSpendLimitUserScope or BetaSpendLimitSeatTierScope or BetaSpendLimitRBACGroupScope or 4 more`

      - `BetaSpendLimitUserScope object`

        Scope selecting a single member of the organization.

        - `type: "user"`

          Scope type. Always `user` for this scope.

          default: user

        - `user_id: string`

          Tagged ID of the member the spend limit applies to.

      - `BetaSpendLimitSeatTierScope object`

        - `type: "seat_tier"`

          default: seat_tier

        - `seat_tier: string`

      - `BetaSpendLimitRBACGroupScope object`

        - `type: "rbac_group"`

          default: rbac_group

        - `rbac_group_id: string`

      - `BetaSpendLimitOrganizationServiceScope object`

        - `type: "organization_service"`

          default: organization_service

        - `service: string`

      - `BetaSpendLimitOrganizationScope object`

        - `type: "organization"`

          default: organization

      - `BetaSpendLimitWorkspaceScope object`

        Scope selecting one workspace of a Claude Console organization.

        - `type: "workspace"`

          Scope type. Always `workspace` for this scope.

          default: workspace

        - `workspace_id: string`

          Tagged ID of the workspace the spend limit applies to.

      - `BetaSpendLimitUsageTierScope object`

        Scope of the monthly spend cap Anthropic sets for a Claude Console
        organization from its usage tier, or a higher cap Anthropic granted the
        organization. Read-only; its `created_at` and `updated_at` are the
        organization's creation time, so `amount` can change while `updated_at` stays
        the same.

        - `type: "usage_tier"`

          Scope type. Always `usage_tier` for this scope.

          default: usage_tier

    - `source: BetaSpendLimitUserScope or BetaSpendLimitSeatTierScope or BetaSpendLimitRBACGroupScope or 4 more`

      - `BetaSpendLimitUserScope object`

        Scope selecting a single member of the organization.

      - `BetaSpendLimitSeatTierScope object`

      - `BetaSpendLimitRBACGroupScope object`

      - `BetaSpendLimitOrganizationServiceScope object`

      - `BetaSpendLimitOrganizationScope object`

      - `BetaSpendLimitWorkspaceScope object`

        Scope selecting one workspace of a Claude Console organization.

      - `BetaSpendLimitUsageTierScope object`

        Scope of the monthly spend cap Anthropic sets for a Claude Console
        organization from its usage tier, or a higher cap Anthropic granted the
        organization. Read-only; its `created_at` and `updated_at` are the
        organization's creation time, so `amount` can change while `updated_at` stays
        the same.

    - `spend_limit_id: string`

  - `status: BetaSpendLimitIncreaseRequestStatus`

    - `"approved"`

    - `"denied"`

    - `"pending"`

- `next_page: string or null`

  Opaque cursor to pass as `page` to fetch the next page, or `null` when there are no more pages.
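
Both `amount` and `period_to_date_spend` in `spend_summary` are strings in minor units, but only the spend can be fractional. One way to compare them without floating-point error is to scale both to thousandths of a minor unit. This sketch assumes `currency` is `USD` (100 cents per dollar) and that a JSON `null` arrives as the text `null`. The helpers `to_milli` and `remaining_usd` are hypothetical.

```bash
# Hypothetical helper: scale a minor-unit string to integer thousandths.
to_milli() {
  local whole=${1%%.*} frac=000
  if [[ $1 == *.* ]]; then
    frac="${1#*.}000"  # Right-pad so at least three fractional digits exist.
  fi
  echo $(( 10#$whole * 1000 + 10#${frac:0:3} ))
}

# Hypothetical helper: remaining spend for one period, in dollars.
# Assumption: currency is USD, so 1 dollar = 100000 thousandths of a cent.
remaining_usd() {
  local amount=$1 spend=$2 left
  if [[ $amount == null ]]; then
    echo "no limit for this period"
    return
  fi
  left=$(( $(to_milli "$amount") - $(to_milli "$spend") ))
  if (( left < 0 )); then
    left=0  # Spend has passed the limit; report nothing remaining.
  fi
  # Truncate any fraction of a cent so the remainder is never overstated.
  printf '%d.%02d\n' $(( left / 100000 )) $(( left % 100000 / 1000 ))
}

remaining_usd 50000 12050.5  # prints 379.49
```

A spend of `"0"` can also mean the reading is unavailable, so a full remainder should not be treated as proof that the member has spent nothing.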

## Example

```bash
curl https://api.anthropic.com/v1/organizations/spend_limit_increase_requests \
    -H 'anthropic-version: 2026-10-21' \
    -H "Authorization: Bearer $ANTHROPIC_API_KEY"
```
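
The call above returns a single page. A minimal sketch of fetching every page feeds each response's `next_page` back in as `page`. It assumes `jq` is installed and that a `null` `next_page` marks the last page. The function name `list_all_requests` is hypothetical.

```bash
# Hypothetical helper: print every request as one JSON object per line.
list_all_requests() {
  local page="" body args
  while :; do
    args=(--data-urlencode 'limit=1000')  # Documented maximum page size.
    if [[ -n $page ]]; then
      args+=(--data-urlencode "page=${page}")
    fi

    body=$(curl --silent --show-error --fail --get \
        https://api.anthropic.com/v1/organizations/spend_limit_increase_requests \
        -H 'anthropic-version: 2026-10-21' \
        -H "Authorization: Bearer $ANTHROPIC_API_KEY" \
        "${args[@]}") || return 1

    jq -c '.data[]' <<<"$body"

    # Assumption: a null next_page means there are no more pages.
    page=$(jq -r '.next_page // empty' <<<"$body")
    [[ -n $page ]] || break
  done
}
```

The cursor is opaque, so the sketch passes it back unchanged apart from URL encoding.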

### Response (200)

```json
{
  "data": [
    {
      "id": "id",
      "actor": {
        "deleted": true,
        "email_address": "email_address",
        "name": "name",
        "type": "user_actor",
        "user_id": "user_01WxYzAbCdEfGhJkMnPqRsTu"
      },
      "created_at": "2019-12-27T18:11:19.117Z",
      "period": "daily",
      "resolution": {
        "type": "decision"
      },
      "resolved_at": "2019-12-27T18:11:19.117Z",
      "resolved_by": {
        "deleted": true,
        "email_address": "email_address",
        "name": "name",
        "type": "user_actor",
        "user_id": "user_01WxYzAbCdEfGhJkMnPqRsTu"
      },
      "spend_summary": {
        "actor": {
          "deleted": true,
          "email_address": "email_address",
          "name": "name",
          "type": "user_actor",
          "user_id": "user_01WxYzAbCdEfGhJkMnPqRsTu"
        },
        "amount": "50000",
        "auto_raise": {
          "expires_at": "2019-12-27T18:11:19.117Z",
          "reverts_to": {
            "amount": "50000",
            "type": "amount"
          },
          "spend_limit_increase_request_id": "spend_limit_increase_request_id"
        },
        "currency": "USD",
        "period": "daily",
        "period_to_date_spend": "12050.5",
        "scope": {
          "type": "user",
          "user_id": "user_01WxYzAbCdEfGhJkMnPqRsTu"
        },
        "source": {
          "type": "user",
          "user_id": "user_01WxYzAbCdEfGhJkMnPqRsTu"
        },
        "spend_limit_id": "spend_limit_id"
      },
      "status": "approved",
      "type": "spend_limit_increase_request"
    }
  ],
  "next_page": "next_page"
}
```
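
Both `actor` and `resolution` are unions distinguished by `type`, and several of their fields are nullable. The following sketch shows one way to branch on them when reading a response like the one above. It assumes `jq` is installed; the function name `summarize_requests` and the wording of the outcome column are hypothetical.

```bash
# Hypothetical helper: read a response body on stdin and print one
# tab-separated row per request: id, requester, period, outcome.
summarize_requests() {
  jq -r '
    .data[]
    # name can be null, so fall back to the tagged user ID.
    | (.actor
       | if .type == "user_actor" then (.name // .user_id)
         else .scoped_api_key_id end) as $who
    # resolution is null while the request is pending.
    | (if .resolution == null then "awaiting a decision"
       elif .resolution.type == "auto_approval" then
         "auto-approved: +\(.resolution.increase_amount) to \(.resolution.amount) \(.resolution.currency) minor units"
       else "\(.status) by decision" end) as $outcome
    | [.id, $who, .period, $outcome]
    | @tsv
  '
}
```

A `decision` resolution does not say which way the request went, so that branch reads the outcome from `status`.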