---
title: List Spend Limits
url: https://platform.claude.com/docs/en/api/beta/organization/spend_limits/list
---

# List Spend Limits

**GET** `/v1/organizations/spend_limits`

List the organization's spend limits.

Listing a Claude Console organization's limits is in an early access preview.
To request access, contact your Anthropic account team. These limits, including
any read-only `usage_tier` limit, are returned newest first.

A Claude Enterprise organization's limits are grouped by scope type, in the
order `organization`, `seat_tier`, `rbac_group`, `organization_service`,
`user`. Within a type, they are returned in a fixed order that is not creation
order.
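
Because the order differs by organization type, a client that needs creation order may want to sort on `created_at` itself. A minimal sketch, assuming `jq` is installed and that every `created_at` value uses the same UTC format; the function name `ids_newest_first` is hypothetical.

```bash
# Hypothetical helper: reads one list response on stdin and prints limit IDs, newest first.
# Assumption: all created_at values share one UTC format, so string order matches time order.
ids_newest_first() {
  jq -r '.data | sort_by(.created_at) | reverse | .[].id'
}
```

This sorts a single page only, for example `ids_newest_first < response.json`. To order every limit, collect all pages before sorting.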

## Query parameters

- `limit: optional number`

  Maximum number of limits per page. Defaults to `20`.

  default: 20, minimum: 1, maximum: 1000

- `page: optional string`

  Opaque cursor from a previous response's `next_page` field.

- `"scope_type[]": optional array of "organization" or "organization_service" or "rbac_group" or 4 more`

  Return only limits with these scope types. Omit to return all scope types. Requesting a scope type that doesn't apply to the organization returns a 400 error.

  maxItems: 100

  - `"organization"`

  - `"organization_service"`

  - `"rbac_group"`

  - `"seat_tier"`

  - `"usage_tier"`

  - `"user"`

  - `"workspace"`

- `workspace_id: optional string`

  Return only the limits whose `scope.workspace_id` is this workspace (`wrkspc_...`). Claude Console organizations only; other organizations get a 400 error.
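
The filters above can be sketched with `curl` as follows. The URL and headers come from the example request on this page. The function names are hypothetical, and the sketch assumes that an array parameter is sent by repeating the `scope_type[]` key once per value.

```bash
# Hypothetical helper: GET the endpoint; -G makes curl send -d data as the query string.
spend_limits_get() {
  curl -sS -G https://api.anthropic.com/v1/organizations/spend_limits \
    -H 'anthropic-version: 2026-10-21' \
    -H 'anthropic-beta: spend-limit-reads-2026-09-26' \
    -H "Authorization: Bearer $ANTHROPIC_API_KEY" \
    "$@"
}

# Hypothetical helper: filter by one or more scope types.
# Assumption: arrays are encoded by repeating the key; %5B%5D is the encoded form of [].
list_limits_by_scope() {
  local query='limit=100' scope
  for scope in "$@"; do
    query="$query&scope_type%5B%5D=$scope"
  done
  spend_limits_get -d "$query"
}

# Hypothetical helper: filter by workspace (Claude Console organizations only).
list_workspace_limits() {
  spend_limits_get --data-urlencode "workspace_id=$1"
}
```

For example, `list_limits_by_scope organization workspace` requests up to 100 limits of those two scope types.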

## Headers

- `"anthropic-version": optional string`

  The version of the Claude API you want to use.

  Read more about [versioning and our version history](https://platform.claude.com/docs/en/api/versioning?sdk=http).

- `"anthropic-beta": array of AnthropicBeta`

  This endpoint is in beta: requests must send `spend-limit-reads-2026-09-26` in this header.

  - `string`

  - `"computer-use-2024-10-22"`

  - `"computer-use-2025-01-24"`

  - `"output-128k-2025-02-19"`

  - `"mcp-client-2025-04-04"`

  - `"mcp-client-2025-11-20"`

  - `"dev-full-thinking-2025-05-14"`

  - `"interleaved-thinking-2025-05-14"`

  - `"code-execution-2025-05-22"`

  - `"context-1m-2025-08-07"`

  - `"context-management-2025-06-27"`

  - `"model-context-window-exceeded-2025-08-26"`

  - `"fast-mode-2026-02-01"`

  - `"output-300k-2026-03-24"`

  - `"user-profiles-2026-03-24"`

  - `"user-profiles-2026-08-18"`

  - `"user-profiles-2026-09-04"`

  - `"advisor-tool-2026-03-01"`

  - `"managed-agents-2026-04-01"`

  - `"dreaming-2026-04-21"`

  - `"thinking-token-count-2026-05-13"`

  - `"server-side-fallback-2026-06-01"`

  - `"server-side-fallback-2026-07-01"`

  - `"fallback-credit-2026-06-01"`

  - `"fallback-credit-2026-07-01"`

  - `"agent-memory-2026-07-22"`

  - `"mid-conversation-tool-changes-2026-07-01"`

  - `"compact-2026-01-12"`

  - `"computer-use-2025-11-24"`

  - `"mcp-tunnels-2026-06-22"`

  - `"structured-outputs-2025-11-13"`

  - `"task-budgets-2026-03-13"`

  - `"thinking-display-updates-2026-08-18"`

  - `"mid-conversation-output-config-2026-07-01"`

  - `"thinking-binding-controls-2026-08-01"`

  - `"mid-conversation-system-clear-at-2026-08-21"`

  - `"compact-2026-09-04"`

  - `"inline-tools-2026-09-15"`

  - `"mcp-client-2026-09-15"`

  - `"ce-plugins-2026-09-01"`

  - `"spend-limit-reads-2026-09-26"`

  - `"telemetry-destinations-2026-08-11"`

  - `"webhooks-2026-10-07"`

  - `"admin-user-sign-out-2026-10-08"`

  - `"message-threads-2026-08-12"`

  - `"analytics-usage-cost-2026-08-24"`

  - `"experimental-claude-tag-2026-10-21"`

  - `"admin-ip-allowlist-2026-10-22"`

  - `"ce-claude-code-managed-settings-2026-10-06"`

  - `"ce-connectors-2026-09-16"`

  - `"ce-project-tags-2026-10-09"`

  - `"efs-2026-10-01"`

  - `"google-managed-data-controls-2026-09-01"`

  - `"mcp-client-2026-11-21"`

  - `"platform-efs-attestation-2026-11-05"`

  - `"resumption-2026-10-08"`

  - `"thinking-display-titles-2026-12-01"`

  - `"user-profiles-billing-2026-10-01"`

## Returns

- `data: array of BetaSpendLimit`

  - `type: "spend_limit"`

    Object type. Always `spend_limit`.

    default: spend_limit

  - `id: string`

    Unique tagged ID of the spend limit (`spl_...`).

  - `amount: string or null`

    Limit amount as a non-negative integer decimal string in the minor unit of `currency` (cents for USD): `"50000"` is $500.00. `null` means no numeric cap is configured at this scope; see the effective report to check whether a limit applies.

  - `auto_raise: BetaSpendLimitAutoRaise or null`

    Read-only. The automatic raise on this limit, or `null` if it has none. Only a Claude Enterprise member's per-user limit can have one. The raise is set when the member's spend-limit increase request is approved automatically, and Anthropic reverts the limit some time after the raise's `expires_at`.

    Setting the limit to a different amount before the revert, through this API or in claude.ai, ends the raise permanently: this field becomes `null` and the limit is not reverted, even if a later write sets the raised amount again. Setting the same amount leaves the raise in place, and the limit still reverts. An automatic approval in a later period can start a new raise on the same limit.

    - `expires_at: string`

      RFC 3339 datetime at which the raise expires: the start of the limit's next period. The limit keeps the raised amount until Anthropic reverts it some time later, so this can be in the past.

      format: date-time

    - `reverts_to: BetaSpendLimitAutoRaiseRevertsTo`

      What the revert does: restore the member's earlier per-user amount, or remove this limit so an inherited one applies again.

      - `BetaSpendLimitAutoRaiseRevertsToAmount object`

        The member had a per-user limit before the raise. The revert restores
        this amount.

        - `type: "amount"`

          Always `amount` for this variant.

          default: amount

        - `amount: string`

          The per-user limit the member had before the raise, as a non-negative integer decimal string in the minor unit of the limit's `currency`.

      - `BetaSpendLimitAutoRaiseRevertsToInherited object`

        The member had no per-user limit for this period before the raise. The
        revert removes this limit, and any inherited limit applies again.

        - `type: "inherited"`

          Always `inherited` for this variant.

          default: inherited

    - `spend_limit_increase_request_id: string`

      Tagged ID (`slir_...`) of the spend-limit increase request whose automatic approval set this limit.

  - `created_at: string`

    RFC 3339 datetime at which the spend limit was created.

    format: date-time

  - `currency: string`

    ISO 4217 code of the organization's billing currency; `amount` is expressed in this currency's minor unit.

  - `is_enabled: boolean`

    Read-only. `false` on the `organization` limit when extra usage is switched off for this organization; `amount` is kept and applies again when extra usage is switched back on. Always `true` for other limits.

  - `period: BetaSpendLimitPeriod`

    Length of the window after which the limit resets. `amount` caps spend within each period.

    - `"daily"`

    - `"monthly"`

    - `"weekly"`

  - `scope: BetaSpendLimitUserScope or BetaSpendLimitSeatTierScope or BetaSpendLimitRBACGroupScope or 4 more`

    What the limit applies to. A tagged union on `type`; each variant carries the identifier for its scope.

    - `BetaSpendLimitUserScope object`

      Scope selecting a single member of the organization.

      - `type: "user"`

        Scope type. Always `user` for this scope.

        default: user

      - `user_id: string`

        Tagged ID of the member the spend limit applies to.

    - `BetaSpendLimitSeatTierScope object`

      - `type: "seat_tier"`

        default: seat_tier

      - `seat_tier: string`

    - `BetaSpendLimitRBACGroupScope object`

      - `type: "rbac_group"`

        default: rbac_group

      - `rbac_group_id: string`

    - `BetaSpendLimitOrganizationServiceScope object`

      - `type: "organization_service"`

        default: organization_service

      - `service: string`

    - `BetaSpendLimitOrganizationScope object`

      - `type: "organization"`

        default: organization

    - `BetaSpendLimitWorkspaceScope object`

      Scope selecting one workspace of a Claude Console organization.

      - `type: "workspace"`

        Scope type. Always `workspace` for this scope.

        default: workspace

      - `workspace_id: string`

        Tagged ID of the workspace the spend limit applies to.

    - `BetaSpendLimitUsageTierScope object`

      Scope of the monthly spend cap Anthropic sets for a Claude Console
      organization from its usage tier, or a higher cap Anthropic granted the
      organization. Read-only; its `created_at` and `updated_at` are the
      organization's creation time, so `amount` can change while `updated_at` stays
      the same.

      - `type: "usage_tier"`

        Scope type. Always `usage_tier` for this scope.

        default: usage_tier

  - `updated_at: string`

    RFC 3339 datetime at which the spend limit was last modified.

    format: date-time

- `next_page: string or null`

  Opaque cursor to pass as the `page` query parameter of a subsequent request.
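
The nullable `amount`, the `scope` union, and the `auto_raise.reverts_to` union each need a branch when reading a response. A minimal sketch that prints one tab-separated row per limit, assuming `jq` is installed and that the currency has 100 minor units per major unit (as USD does). The name `summarize_limits` and the output labels are hypothetical.

```bash
# Hypothetical helper: reads one list response on stdin, prints one row per limit.
summarize_limits() {
  jq -r '
    # Assumption: 100 minor units per major unit, so "50000" becomes "500.00".
    def major:
      tonumber
      | "\(. / 100 | floor).\(. % 100 | tostring | if length == 1 then "0" + . else . end)";

    # The organization and usage_tier scopes carry no identifier field.
    def scope_id:
      .user_id // .seat_tier // .rbac_group_id // .service // .workspace_id // "-";

    # Describe what happens when an automatic raise is reverted.
    def revert:
      if . == null then "no auto-raise"
      elif .reverts_to.type == "amount" then "reverts to \(.reverts_to.amount | major)"
      else "reverts to inherited limit"
      end;

    .data[]
    | [ .id,
        .scope.type,
        (.scope | scope_id),
        .period,
        (if .amount == null then "no numeric cap" else "\(.amount | major) \(.currency)" end),
        (.auto_raise | revert)
      ]
    | @tsv
  '
}
```

The `null` check comes before the conversion so that a limit without a numeric cap is not mistaken for a zero amount.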

## Errors

Any method can also return the general [HTTP errors](https://platform.claude.com/docs/en/api/errors?sdk=http).

Each code below is the value of `error.details.error_code` in the response body.

- `organization_type_not_supported` (HTTP status 400)

  The endpoint does not support the organization's type. Each endpoint's description says which organization types it supports.
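
A client can branch on `error.details.error_code` rather than on message text. A minimal sketch, assuming `jq` is installed and that general HTTP errors may omit the code; the name `describe_error` and its messages are hypothetical.

```bash
# Hypothetical helper: reads an error response body on stdin and prints a short description.
describe_error() {
  local code
  # Assumption: details or error_code may be absent; "// empty" then yields an empty string.
  code=$(jq -r '.error.details.error_code // empty')
  case "$code" in
    organization_type_not_supported)
      echo "This endpoint does not support the organization type." ;;
    "")
      echo "No error_code present; check the HTTP status." ;;
    *)
      echo "Unrecognized error_code: $code" ;;
  esac
}
```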

## Example

```bash
curl https://api.anthropic.com/v1/organizations/spend_limits \
    -H 'anthropic-version: 2026-10-21' \
    -H 'anthropic-beta: spend-limit-reads-2026-09-26' \
    -H "Authorization: Bearer $ANTHROPIC_API_KEY"
```

### Response (200)

```json
{
  "data": [
    {
      "id": "id",
      "amount": "50000",
      "auto_raise": {
        "expires_at": "2019-12-27T18:11:19.117Z",
        "reverts_to": {
          "amount": "50000",
          "type": "amount"
        },
        "spend_limit_increase_request_id": "spend_limit_increase_request_id"
      },
      "created_at": "2019-12-27T18:11:19.117Z",
      "currency": "USD",
      "is_enabled": true,
      "period": "daily",
      "scope": {
        "type": "user",
        "user_id": "user_01WxYzAbCdEfGhJkMnPqRsTu"
      },
      "type": "spend_limit",
      "updated_at": "2019-12-27T18:11:19.117Z"
    }
  ],
  "next_page": "next_page"
}
```
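
To read every limit, pass each response's `next_page` back as the `page` parameter. A minimal sketch, assuming `jq` is installed and that a `null` `next_page` marks the last page; the name `list_all_limits` is hypothetical.

```bash
# Hypothetical helper: prints every spend limit as one JSON object per line.
list_all_limits() {
  local page='' response
  while :; do
    # The page argument is added only once a cursor is known; --fail stops on HTTP errors.
    response=$(curl -sS --fail -G https://api.anthropic.com/v1/organizations/spend_limits \
      -H 'anthropic-version: 2026-10-21' \
      -H 'anthropic-beta: spend-limit-reads-2026-09-26' \
      -H "Authorization: Bearer $ANTHROPIC_API_KEY" \
      -d 'limit=1000' \
      ${page:+--data-urlencode "page=$page"}) || return 1
    printf '%s\n' "$response" | jq -c '.data[]'
    # Assumption: a null next_page means there are no more pages.
    page=$(printf '%s\n' "$response" | jq -r '.next_page // empty')
    [ -n "$page" ] || break
  done
}
```

The cursor is opaque, so the sketch URL-encodes it and passes it through unchanged. Using the maximum `limit` of `1000` keeps the number of requests low.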