---
title: List Telemetry Destination Workspaces
url: https://platform.claude.com/docs/en/api/beta/organization/telemetry_destinations/workspaces/list
---

# List Telemetry Destination Workspaces

**GET** `/v1/organizations/telemetry_destinations/{destination_id}/workspaces`

List the entries on a telemetry destination's workspace list, newest entry first.

A destination whose `workspaces.type` is `all` has no workspace list, so the request returns an empty page. Where a list exists, it includes archived workspaces.

See the [OpenTelemetry export guide](https://platform.claude.com/docs/en/manage-claude/opentelemetry/api?sdk=http#choose-workspaces-for-a-destination) to learn more about choosing a destination's workspaces.

## Path parameters

- `destination_id: string`

  ID of the destination (`tdst_...`).

## Query parameters

- `limit: optional number`

  Number of entries to return per page, between 1 and 1,000. Defaults to 20.

  format: int32

- `page: optional string`

  Opaque cursor from a previous response's `next_page`. Omit it to get the first page.
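
As a minimal sketch of how the two query parameters combine, the function below requests a single page. The function name `list_workspaces_page` and its client-side range check are hypothetical additions, not part of the API; the URL, version, and authorization header are taken from the example on this page.

```bash
# Hypothetical helper: request one page of a destination's workspace list.
# Usage: list_workspaces_page DESTINATION_ID [LIMIT] [PAGE]
list_workspaces_page() {
  local destination_id="$1" limit="${2:-20}" page="${3:-}"

  # Illustrative client-side check: limit must be an integer from 1 to 1000.
  case "$limit" in
    *[!0-9]*) echo "limit must be an integer" >&2; return 2 ;;
  esac
  if [ "$limit" -lt 1 ] || [ "$limit" -gt 1000 ]; then
    echo "limit must be between 1 and 1000" >&2
    return 2
  fi

  # --get moves the --data-urlencode pairs into the query string.
  # The page parameter is sent only when a cursor was given.
  curl --silent --show-error --fail --get \
    "https://api.anthropic.com/v1/organizations/telemetry_destinations/$destination_id/workspaces" \
    --data-urlencode "limit=$limit" \
    ${page:+--data-urlencode "page=$page"} \
    -H 'anthropic-version: 2026-10-21' \
    -H "Authorization: Bearer $ANTHROPIC_API_KEY"
}
```

For example, `list_workspaces_page "$DESTINATION_ID" 100` asks for the first 100 entries. Because the cursor is opaque, the sketch URL-encodes it instead of assuming it is safe to paste into a URL.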

## Headers

- `"anthropic-version": optional string`

  The version of the Claude API you want to use.

  Read more about [versioning and our version history](https://platform.claude.com/docs/en/api/versioning?sdk=http).

- `"anthropic-beta": optional array of AnthropicBeta`

  Optional header to specify the beta version(s) you want to use.

  - `string`

  - `"computer-use-2024-10-22"`

  - `"computer-use-2025-01-24"`

  - `"output-128k-2025-02-19"`

  - `"mcp-client-2025-04-04"`

  - `"mcp-client-2025-11-20"`

  - `"dev-full-thinking-2025-05-14"`

  - `"interleaved-thinking-2025-05-14"`

  - `"code-execution-2025-05-22"`

  - `"context-1m-2025-08-07"`

  - `"context-management-2025-06-27"`

  - `"model-context-window-exceeded-2025-08-26"`

  - `"fast-mode-2026-02-01"`

  - `"output-300k-2026-03-24"`

  - `"user-profiles-2026-03-24"`

  - `"user-profiles-2026-08-18"`

  - `"user-profiles-2026-09-04"`

  - `"advisor-tool-2026-03-01"`

  - `"managed-agents-2026-04-01"`

  - `"dreaming-2026-04-21"`

  - `"thinking-token-count-2026-05-13"`

  - `"server-side-fallback-2026-06-01"`

  - `"server-side-fallback-2026-07-01"`

  - `"fallback-credit-2026-06-01"`

  - `"fallback-credit-2026-07-01"`

  - `"agent-memory-2026-07-22"`

  - `"mid-conversation-tool-changes-2026-07-01"`

  - `"compact-2026-01-12"`

  - `"computer-use-2025-11-24"`

  - `"mcp-tunnels-2026-06-22"`

  - `"structured-outputs-2025-11-13"`

  - `"task-budgets-2026-03-13"`

  - `"thinking-display-updates-2026-08-18"`

  - `"mid-conversation-output-config-2026-07-01"`

  - `"thinking-binding-controls-2026-08-01"`

  - `"mid-conversation-system-clear-at-2026-08-21"`

  - `"compact-2026-09-04"`

  - `"inline-tools-2026-09-15"`

  - `"mcp-client-2026-09-15"`

  - `"ce-plugins-2026-09-01"`

  - `"spend-limit-reads-2026-09-26"`

  - `"telemetry-destinations-2026-08-11"`

  - `"webhooks-2026-10-07"`

  - `"admin-user-sign-out-2026-10-08"`

  - `"message-threads-2026-08-12"`

  - `"analytics-usage-cost-2026-08-24"`

  - `"experimental-claude-tag-2026-10-21"`

  - `"admin-ip-allowlist-2026-10-22"`

  - `"ce-claude-code-managed-settings-2026-10-06"`

  - `"ce-connectors-2026-09-16"`

  - `"ce-project-tags-2026-10-09"`

  - `"efs-2026-10-01"`

  - `"google-managed-data-controls-2026-09-01"`

  - `"mcp-client-2026-11-21"`

  - `"platform-efs-attestation-2026-11-05"`

  - `"resumption-2026-10-08"`

  - `"thinking-display-titles-2026-12-01"`

  - `"user-profiles-billing-2026-10-01"`
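
The sketch below shows one way to send the `anthropic-beta` array over HTTP, assuming multiple values are joined with commas in a single header. The function name `list_workspaces_with_betas` is hypothetical, and this page does not say which beta values, if any, the endpoint needs.

```bash
# Hypothetical helper: call the endpoint with one or more beta names.
# Usage: list_workspaces_with_betas DESTINATION_ID BETA [BETA...]
list_workspaces_with_betas() {
  local destination_id="$1" betas
  shift

  # Assumption: array values are sent as one comma-separated header value.
  # IFS is changed only inside the subshell, so "$*" joins with commas there.
  betas="$(IFS=,; printf '%s' "$*")"

  curl --silent --show-error --fail \
    "https://api.anthropic.com/v1/organizations/telemetry_destinations/$destination_id/workspaces" \
    -H 'anthropic-version: 2026-10-21' \
    -H "anthropic-beta: $betas" \
    -H "Authorization: Bearer $ANTHROPIC_API_KEY"
}
```

For example, `list_workspaces_with_betas "$DESTINATION_ID" telemetry-destinations-2026-08-11` sends one value from the list above; that value is chosen only for illustration.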

## Returns

- `data: array of BetaTelemetryDestinationWorkspace`

  Entries on this page, newest first.

  - `type: "telemetry_destination_workspace"`

  - `created_at: string`

    Time the workspace was added to the list.

    format: date-time

  - `telemetry_destination_id: string`

    ID of the telemetry destination (`tdst_...`).

  - `workspace_id: string`

    ID of the workspace (`wrkspc_...`).

- `next_page: string or null`

  Cursor for the next page, to pass as the `page` query parameter. `null` on the last page.
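
To read the whole list, a client can pass each `next_page` value back as `page` until it is `null`. The loop below is a minimal sketch of that pattern, assuming `jq` is installed; the function name `list_all_workspace_ids` is hypothetical, and retries and rate-limit handling are left out.

```bash
# Hypothetical helper: print every workspace ID on a destination's list.
# Assumption: jq is available to parse the JSON response.
# Usage: list_all_workspace_ids DESTINATION_ID
list_all_workspace_ids() {
  local destination_id="$1" page="" response

  while :; do
    # The first request has no cursor; later requests send the previous next_page.
    response="$(curl --silent --show-error --fail --get \
      "https://api.anthropic.com/v1/organizations/telemetry_destinations/$destination_id/workspaces" \
      --data-urlencode "limit=1000" \
      ${page:+--data-urlencode "page=$page"} \
      -H 'anthropic-version: 2026-10-21' \
      -H "Authorization: Bearer $ANTHROPIC_API_KEY")" || return 1

    # One ID per line, in the order returned (newest first).
    printf '%s\n' "$response" | jq -r '.data[].workspace_id'

    # "// empty" turns a null next_page into an empty string, which ends the loop.
    page="$(printf '%s\n' "$response" | jq -r '.next_page // empty')"
    [ -n "$page" ] || break
  done
}
```

The sketch uses the maximum `limit` to keep the number of requests low. It prints nothing for a destination whose `workspaces.type` is `all`, so empty output does not mean that the destination covers no workspaces.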

## Example

```bash
# Fetch the first page with the default limit of 20 entries.
curl "https://api.anthropic.com/v1/organizations/telemetry_destinations/$DESTINATION_ID/workspaces" \
    -H 'anthropic-version: 2026-10-21' \
    -H "Authorization: Bearer $ANTHROPIC_API_KEY"
```

### Response (200)

```json
{
  "data": [
    {
      "created_at": "2019-12-27T18:11:19.117Z",
      "telemetry_destination_id": "telemetry_destination_id",
      "type": "telemetry_destination_workspace",
      "workspace_id": "workspace_id"
    }
  ],
  "next_page": "next_page"
}
```

## Example (Claude Platform on AWS)

```bash
# Sign the request with AWS Signature Version 4 using the AWS credentials in the environment.
curl "https://aws-external-anthropic.$AWS_REGION.api.aws/v1/organizations/telemetry_destinations/$DESTINATION_ID/workspaces" \
    -H 'anthropic-version: 2026-10-21' \
    --aws-sigv4 "aws:amz:$AWS_REGION:aws-external-anthropic" \
    --user "$AWS_ACCESS_KEY_ID:$AWS_SECRET_ACCESS_KEY" \
    -H "x-amz-security-token: $AWS_SESSION_TOKEN" \
    -H "anthropic-workspace-id: $ANTHROPIC_AWS_WORKSPACE_ID"
```

## Example (Google Cloud, Anthropic managed)

```bash
# Authenticate with an access token from gcloud Application Default Credentials.
curl "https://claude.googleapis.com/v1/projects/$ANTHROPIC_GOOGLE_CLOUD_PROJECT/locations/global/claudeOrganization/invoke/v1/organizations/telemetry_destinations/$DESTINATION_ID/workspaces" \
    -H 'anthropic-version: 2026-10-21' \
    -H "Authorization: Bearer $(gcloud auth application-default print-access-token)"
```