---
title: List Telemetry Destinations
url: https://platform.claude.com/docs/en/api/beta/organization/telemetry_destinations/list
---

# List Telemetry Destinations

**GET** `/v1/organizations/telemetry_destinations`

List the organization's telemetry destinations, newest first. Optionally, return only the destinations that cover given workspaces.

See the [OpenTelemetry export guide](https://platform.claude.com/docs/en/manage-claude/opentelemetry/api?sdk=http) to learn more about destinations.

## Query parameters

- `limit: optional number`

  Number of destinations to return per page, between 1 and 1,000. Defaults to 20.

  format: int32

- `page: optional string`

  Opaque cursor from a previous response's `next_page`. Leave it out to get the first page.

- `"workspace_ids[]": optional array of string`

  Return only the destinations that cover at least one of these workspaces (`wrkspc_...`).

  Send at most 100 IDs, as `workspace_ids[]`. A destination covers a workspace when its `workspaces.type` is `all`, when its `include` list contains the workspace, or when its `exclude` list doesn't contain it. Both enabled and disabled destinations can match. An ID that doesn't belong to one of the organization's workspaces matches no destination, not even one whose type is `all`.
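
The `workspace_ids[]` matching rule can be sketched locally for one destination and one ID. This is an illustration of the rule, not the API's implementation. The functions `in_list` and `matches_filter`, the space-separated list format, and the IDs `wrkspc_a`, `wrkspc_b`, and `wrkspc_other` are hypothetical.

```bash
# Hypothetical helper: succeeds when the space-separated list $1 contains the word $2.
in_list() {
  case " $1 " in
    *" $2 "*) return 0 ;;
    *) return 1 ;;
  esac
}

# Hypothetical helper: prints "match" or "no match".
# Arguments: workspaces.type, the destination's list, the organization's workspaces, the ID to test.
matches_filter() {
  # An ID outside the organization never matches, even when the type is "all".
  if ! in_list "$3" "$4"; then
    echo "no match"
    return 0
  fi
  case "$1" in
    all) echo "match" ;;
    include) if in_list "$2" "$4"; then echo "match"; else echo "no match"; fi ;;
    exclude) if in_list "$2" "$4"; then echo "no match"; else echo "match"; fi ;;
  esac
}

org="wrkspc_a wrkspc_b"  # hypothetical workspace IDs
matches_filter all "" "$org" wrkspc_a              # match
matches_filter include "wrkspc_a" "$org" wrkspc_b  # no match
matches_filter exclude "wrkspc_a" "$org" wrkspc_b  # match
matches_filter all "" "$org" wrkspc_other          # no match
```

With several IDs, a destination is returned when at least one of them matches.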

## Headers

- `"anthropic-version": optional string`

  The version of the Claude API you want to use.

  Read more about [versioning and our version history](https://platform.claude.com/docs/en/api/versioning?sdk=http).

- `"anthropic-beta": optional array of AnthropicBeta`

  Optional header to specify the beta version(s) you want to use.

  - `string`

  - `"computer-use-2024-10-22"`

  - `"computer-use-2025-01-24"`

  - `"output-128k-2025-02-19"`

  - `"mcp-client-2025-04-04"`

  - `"mcp-client-2025-11-20"`

  - `"dev-full-thinking-2025-05-14"`

  - `"interleaved-thinking-2025-05-14"`

  - `"code-execution-2025-05-22"`

  - `"context-1m-2025-08-07"`

  - `"context-management-2025-06-27"`

  - `"model-context-window-exceeded-2025-08-26"`

  - `"fast-mode-2026-02-01"`

  - `"output-300k-2026-03-24"`

  - `"user-profiles-2026-03-24"`

  - `"user-profiles-2026-08-18"`

  - `"user-profiles-2026-09-04"`

  - `"advisor-tool-2026-03-01"`

  - `"managed-agents-2026-04-01"`

  - `"dreaming-2026-04-21"`

  - `"thinking-token-count-2026-05-13"`

  - `"server-side-fallback-2026-06-01"`

  - `"server-side-fallback-2026-07-01"`

  - `"fallback-credit-2026-06-01"`

  - `"fallback-credit-2026-07-01"`

  - `"agent-memory-2026-07-22"`

  - `"mid-conversation-tool-changes-2026-07-01"`

  - `"compact-2026-01-12"`

  - `"computer-use-2025-11-24"`

  - `"mcp-tunnels-2026-06-22"`

  - `"structured-outputs-2025-11-13"`

  - `"task-budgets-2026-03-13"`

  - `"thinking-display-updates-2026-08-18"`

  - `"mid-conversation-output-config-2026-07-01"`

  - `"thinking-binding-controls-2026-08-01"`

  - `"mid-conversation-system-clear-at-2026-08-21"`

  - `"compact-2026-09-04"`

  - `"inline-tools-2026-09-15"`

  - `"mcp-client-2026-09-15"`

  - `"ce-plugins-2026-09-01"`

  - `"spend-limit-reads-2026-09-26"`

  - `"telemetry-destinations-2026-08-11"`

  - `"webhooks-2026-10-07"`

  - `"admin-user-sign-out-2026-10-08"`

  - `"message-threads-2026-08-12"`

  - `"analytics-usage-cost-2026-08-24"`

  - `"experimental-claude-tag-2026-10-21"`

  - `"admin-ip-allowlist-2026-10-22"`

  - `"ce-claude-code-managed-settings-2026-10-06"`

  - `"ce-connectors-2026-09-16"`

  - `"ce-project-tags-2026-10-09"`

  - `"efs-2026-10-01"`

  - `"google-managed-data-controls-2026-09-01"`

  - `"mcp-client-2026-11-21"`

  - `"platform-efs-attestation-2026-11-05"`

  - `"resumption-2026-10-08"`

  - `"thinking-display-titles-2026-12-01"`

  - `"user-profiles-billing-2026-10-01"`
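
A minimal sketch of sending both headers on a request, assuming that several beta values go in one comma-separated `anthropic-beta` header. The functions `beta_header` and `list_with_beta` are hypothetical, and `telemetry-destinations-2026-08-11` is used only as a sample value from the list, not as a value this endpoint is known to require.

```bash
# Hypothetical helper: joins its arguments into one header line.
# Assumption: multiple beta values are separated by commas.
beta_header() {
  # The subshell keeps the IFS change from leaking into the caller.
  (IFS=,; printf 'anthropic-beta: %s\n' "$*")
}

# Hypothetical helper: lists destinations with the given beta values enabled.
list_with_beta() {
  curl https://api.anthropic.com/v1/organizations/telemetry_destinations \
      -H 'anthropic-version: 2026-10-21' \
      -H "$(beta_header "$@")" \
      -H "Authorization: Bearer $ANTHROPIC_API_KEY"
}

beta_header telemetry-destinations-2026-08-11
# anthropic-beta: telemetry-destinations-2026-08-11
```

Call it as `list_with_beta telemetry-destinations-2026-08-11` with `ANTHROPIC_API_KEY` set.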

## Returns

- `data: array of BetaTelemetryDestination`

  Destinations on this page, newest first.

  - `type: "telemetry_destination"`

  - `id: string`

    The unique ID of the destination (`tdst_...`).

  - `created_at: string`

    Time the destination was created.

    format: date-time

  - `delivery_health: BetaTelemetryDestinationDeliveryHealth`

    The most recent delivery results for this destination.

    - `traces: BetaTelemetryDestinationSignalDeliveryHealth`

      The most recent results of span deliveries to this destination.

      - `last_error: string or null`

        A message that describes the most recent failed delivery to the destination, or `null` if no delivery has failed yet.

        Examples are `temporary DNS failure`, `TLS failure`, `timeout`, `connection failure`, `invalid address`, `HTTP error (status 503)`, and `redirect (status 301)`. The message is `invalid address` both for a hostname that doesn't exist and for an address that isn't publicly routable. It never contains the endpoint's response body, a header value, a network address, or TLS details.

        `last_error` and `last_error_at` always change together. A later successful delivery doesn't clear them. If `last_success_at` is later than `last_error_at`, a delivery has succeeded since this failure.

        See the [OpenTelemetry export guide](https://platform.claude.com/docs/en/manage-claude/opentelemetry/api?sdk=http#delivery-errors) to learn the likely cause of each error.

      - `last_error_at: string or null`

        Time of the failure that `last_error` describes, or `null` if no delivery has failed yet. Changes together with `last_error`.

        format: date-time

      - `last_success_at: string or null`

        Time of the most recent successful delivery to the destination, or `null` if no delivery has succeeded yet.

        format: date-time

  - `display_name: string or null`

    Human-readable name for the destination. Null when none was set.

  - `endpoint_url: string`

    The base URL of the destination's OTLP/HTTP endpoint, exactly as registered.

    On delivery, the API appends the per-signal path, such as `/v1/traces`, unless `traces.endpoint_url` is set.

  - `header_names: array of string`

    Names of the registered request headers. Header values are write-only and are never returned.

  - `state: BetaTelemetryDestinationState`

    Whether the destination receives deliveries.

    - `BetaTelemetryDestinationStateEnabled object`

      The telemetry destination receives the spans of the workspaces that it covers.

      - `type: "enabled"`

    - `BetaTelemetryDestinationStateDisabled object`

      The API doesn't deliver anything to the telemetry destination.

      Spans produced while it is disabled aren't delivered later.

      - `type: "disabled"`

      - `reason: BetaTelemetryDestinationDisabledReason`

        Whether a caller or the API disabled the destination and, when the API did, why. Read-only.

        - `BetaTelemetryDestinationDisabledReasonCaller object`

          A caller disabled the destination with an update that set `state` to `disabled`.

          - `type: "caller"`

        - `BetaTelemetryDestinationDisabledReasonSustainedFailure object`

          The API disabled the destination because deliveries to it kept failing, with no successful delivery in between, for longer than a threshold. Anthropic configures the threshold, and it is not part of this contract. When the most recent failure was an invalid address, the reason is `invalid_address` instead.

          - `type: "sustained_failure"`

        - `BetaTelemetryDestinationDisabledReasonInvalidAddress object`

          The API disabled the destination because deliveries to it failed for longer than the `sustained_failure` threshold, and the most recent failure was an invalid address.

          An address is invalid when the DNS answer says that the endpoint's hostname doesn't exist or doesn't have an address, or when the address that the API would connect to isn't publicly routable or is reserved, for example a loopback, link-local, private-network, or cloud-metadata address. The API doesn't connect to such an address, and retries the delivery a bounded number of times, as it does after a timeout. A DNS lookup that times out or returns a server failure counts as a temporary DNS failure, not an invalid address.

          - `type: "invalid_address"`

        - `BetaTelemetryDestinationDisabledReasonRedirect object`

          The API disabled the destination because the endpoint answered a delivery with a 3xx status. Redirects are never followed, and a single 3xx response disables the destination immediately.

          - `type: "redirect"`

  - `traces: BetaTelemetryDestinationTraces`

    The destination's settings for the traces it receives.

    - `content_mode: BetaTelemetryDestinationContentMode`

      What the exported spans contain.

      - `"metadata_only"`

        The spans contain identifiers, timing, status, token counts, and similar metadata. They don't contain prompt text, completion text, or tool inputs and outputs.

      - `"content"`

        The spans contain the same metadata as `metadata_only`, plus message and tool content.

        An organization with a data-handling restriction, such as under HIPAA, can't choose this mode. The API exports only metadata for such an organization, even to a destination whose `content_mode` is already `content`.

    - `enabled: boolean`

      Whether the destination receives traces. When `enabled` is `false`, the destination keeps its other settings.

    - `endpoint_url: string or null`

      The full URL that the API posts traces to, exactly as registered, or `null` if the destination doesn't have one.

      When it is `null`, the API posts traces to the destination's `endpoint_url` with `/v1/traces` appended.

    - `max_content_bytes: number or null`

      The maximum number of bytes of content that one exported span can contain, or `null` if only the API's maximum applies.

      Content means model prompts and responses, and tool inputs and outputs. The API shortens longer content to this size before it delivers the span. A destination whose `content_mode` is `metadata_only` keeps this value, which takes effect once `content_mode` is `content`.

      format: int32

  - `updated_at: string`

    Time of the last change to the destination's configuration or state. Changes to `delivery_health` don't change it.

    An update that sets a header value always changes `updated_at`, even when the value is the same as before. Adding or removing a single workspace on the destination's list doesn't change `updated_at`, but an update that changes the list does.

    format: date-time

  - `workspaces: BetaTelemetryDestinationWorkspaces`

    Which of the organization's workspaces the destination covers.

    - `BetaTelemetryDestinationWorkspacesAll object`

      The destination covers every workspace of the organization, including the default workspace, archived workspaces, and workspaces created later. This type has no workspace list.

      - `type: "all"`

    - `BetaTelemetryDestinationWorkspacesInclude object`

      The destination covers the workspaces on its list, and no others.

      - `type: "include"`

    - `BetaTelemetryDestinationWorkspacesExclude object`

      The destination covers every workspace of the organization except the workspaces on its list. A workspace created later is covered until it is added to the list.

      - `type: "exclude"`

- `next_page: string or null`

  Cursor for the next page. Null on the last page.
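
Two of the rules in these fields can be sketched as small client-side checks: which URL receives traces, and whether a delivery has succeeded since the last failure. The functions `traces_url` and `delivery_status`, the status labels, and the `example.com` URLs are hypothetical. The sketch assumes that an empty string stands for `null` and that both timestamps use the same UTC format so that string order matches time order.

```bash
# Hypothetical helper. Arguments: endpoint_url, traces.endpoint_url ("" for null).
traces_url() {
  if [ -n "$2" ]; then
    echo "$2"            # traces.endpoint_url is a full URL and is used as registered
  else
    echo "$1/v1/traces"  # endpoint_url with /v1/traces appended
  fi
}

# Hypothetical helper. Arguments: last_error_at, last_success_at ("" for null).
delivery_status() {
  if [ -z "$1" ] && [ -z "$2" ]; then
    echo "no deliveries yet"
  elif [ -z "$1" ]; then
    echo "healthy"    # no delivery has failed
  elif [ -n "$2" ] && [ "$2" \> "$1" ]; then
    echo "recovered"  # last_error is still set, but a later delivery succeeded
  else
    echo "failing"    # no success is recorded after the last failure
  fi
}

traces_url "https://otel.example.com" ""
# https://otel.example.com/v1/traces
delivery_status "2019-12-27T18:11:19.117Z" "2019-12-27T18:20:00.000Z"
# recovered
```

Comparing the two timestamps matters because a successful delivery doesn't clear `last_error`, so a non-null `last_error` alone doesn't mean that deliveries are failing now.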

## Example

```bash
curl https://api.anthropic.com/v1/organizations/telemetry_destinations \
    -H 'anthropic-version: 2026-10-21' \
    -H "Authorization: Bearer $ANTHROPIC_API_KEY"
```
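
A minimal sketch of the same request filtered by workspace, assuming that `workspace_ids[]` is repeated once per ID. The function `list_for_workspaces` is hypothetical.

```bash
# Hypothetical helper: lists destinations that cover at least one of the given workspace IDs.
list_for_workspaces() {
  if [ "$#" -gt 100 ]; then
    echo "send at most 100 workspace IDs" >&2
    return 1
  fi

  # Replace each ID argument with a query parameter.
  # Assumption: the parameter repeats once per ID. %5B%5D is the URL-encoded form of [].
  local count="$#" id
  for id in "$@"; do
    set -- "$@" --data-urlencode "workspace_ids%5B%5D=$id"
  done
  shift "$count"

  # --get sends the --data-urlencode values in the query string.
  curl --get https://api.anthropic.com/v1/organizations/telemetry_destinations \
      "$@" \
      -H 'anthropic-version: 2026-10-21' \
      -H "Authorization: Bearer $ANTHROPIC_API_KEY"
}
```

Call it with one or more workspace IDs as arguments. The brackets are encoded by hand because `--data-urlencode` encodes only the value, not the name.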

### Response (200)

```json
{
  "data": [
    {
      "id": "id",
      "created_at": "2019-12-27T18:11:19.117Z",
      "delivery_health": {
        "traces": {
          "last_error": "last_error",
          "last_error_at": "2019-12-27T18:11:19.117Z",
          "last_success_at": "2019-12-27T18:11:19.117Z"
        }
      },
      "display_name": "display_name",
      "endpoint_url": "endpoint_url",
      "header_names": [
        "string"
      ],
      "state": {
        "type": "enabled"
      },
      "traces": {
        "content_mode": "metadata_only",
        "enabled": true,
        "endpoint_url": "endpoint_url",
        "max_content_bytes": 0
      },
      "type": "telemetry_destination",
      "updated_at": "2019-12-27T18:11:19.117Z",
      "workspaces": {
        "type": "all"
      }
    }
  ],
  "next_page": "next_page"
}
```
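
To read every destination, pass each response's `next_page` back as `page` until `next_page` is `null`. A minimal sketch, assuming that `jq` is installed. The function `list_all_destinations` is hypothetical.

```bash
# Hypothetical helper: prints "<id> <state>" for every destination, across all pages.
# Assumption: jq is available for JSON parsing.
list_all_destinations() {
  local page="" body
  while :; do
    # The first request leaves out "page"; later requests send the previous cursor.
    set -- --data-urlencode "limit=1000"
    if [ -n "$page" ]; then
      set -- "$@" --data-urlencode "page=$page"
    fi

    body=$(curl --fail --silent --show-error --get \
        https://api.anthropic.com/v1/organizations/telemetry_destinations \
        "$@" \
        -H 'anthropic-version: 2026-10-21' \
        -H "Authorization: Bearer $ANTHROPIC_API_KEY") || return 1

    printf '%s\n' "$body" | jq -r '.data[] | "\(.id) \(.state.type)"'

    # "// empty" prints nothing when next_page is null, which ends the loop.
    page=$(printf '%s\n' "$body" | jq -r '.next_page // empty')
    [ -n "$page" ] || break
  done
}
```

The cursor is opaque, so the sketch URL-encodes it and sends it back unchanged instead of parsing it.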

## Example (Claude Platform on AWS)

```bash
curl "https://aws-external-anthropic.$AWS_REGION.api.aws/v1/organizations/telemetry_destinations" \
    -H 'anthropic-version: 2026-10-21' \
    --aws-sigv4 "aws:amz:$AWS_REGION:aws-external-anthropic" \
    --user "$AWS_ACCESS_KEY_ID:$AWS_SECRET_ACCESS_KEY" \
    -H "x-amz-security-token: $AWS_SESSION_TOKEN" \
    -H "anthropic-workspace-id: $ANTHROPIC_AWS_WORKSPACE_ID"
```

## Example (Google Cloud, Anthropic managed)

```bash
curl "https://claude.googleapis.com/v1/projects/$ANTHROPIC_GOOGLE_CLOUD_PROJECT/locations/global/claudeOrganization/invoke/v1/organizations/telemetry_destinations" \
    -H 'anthropic-version: 2026-10-21' \
    -H "Authorization: Bearer $(gcloud auth application-default print-access-token)"
```