---
title: List Tunnel Certificates
url: https://platform.claude.com/docs/en/api/beta/tunnels/certificates/list
---

# List Tunnel Certificates

**GET** `/v1/tunnels/{tunnel_id}/certificates`

The Tunnels API is in research preview. It requires the `anthropic-beta: mcp-tunnels-2026-06-22` header and may change without a deprecation period. It supersedes the Admin API endpoints at `/v1/organizations/tunnels`, which remain available during a migration window.

Lists the certificates registered on a tunnel. Archived certificates are excluded unless `include_archived` is set to `true`.

## Path parameters

- `tunnel_id: string`

  ID of the tunnel (`tnl_...`).

## Query parameters

- `include_archived: optional boolean`

  Whether to include archived certificates in the results. Defaults to `false`.

- `limit: optional number`

  Maximum number of certificates to return per page. Defaults to 20; the maximum is 1000.

  format: int32, maximum: 1000

- `page: optional string`

  Opaque pagination cursor, taken from the `next_page` field of a previous `list_tunnel_certificates` response.
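
The following is a minimal sketch of how these query parameters could be passed with `curl`. The function name `list_certificates` and its arguments are hypothetical, the header values are copied from the request example on this page, and serializing the boolean as the literal `true` or `false` is an assumption.

```bash
# Hypothetical helper: request one page of certificates for a tunnel.
# Usage: list_certificates TUNNEL_ID INCLUDE_ARCHIVED LIMIT [PAGE]
list_certificates() {
  tunnel_id=$1
  include_archived=$2   # assumption: sent as the literal "true" or "false"
  limit=$3
  page=${4:-}

  # Reuse the positional parameters to hold curl's query arguments.
  set -- --data-urlencode "include_archived=$include_archived" \
         --data-urlencode "limit=$limit"

  # Send the cursor only when one was supplied.
  if [ -n "$page" ]; then
    set -- "$@" --data-urlencode "page=$page"
  fi

  # -G appends the --data-urlencode values to the URL and issues a GET.
  curl -sS -G "https://api.anthropic.com/v1/tunnels/$tunnel_id/certificates" "$@" \
    -H 'anthropic-version: 2026-10-21' \
    -H 'anthropic-beta: mcp-tunnels-2026-06-22' \
    -H "Authorization: Bearer $ANTHROPIC_API_KEY"
}
```

For example, `list_certificates "$TUNNEL_ID" true 50` requests the first 50 certificates, including archived ones. Because the cursor is opaque, `--data-urlencode` is used so that any reserved characters in it are escaped.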

## Headers

- `"anthropic-version": optional string`

  The version of the Claude API you want to use.

  Read more about [versioning and our version history](https://platform.claude.com/docs/en/api/versioning?sdk=http).

- `"anthropic-beta": optional array of AnthropicBeta`

  This endpoint is in beta: requests must send `mcp-tunnels-2026-06-22` in this header.

  - `string`

  - `"computer-use-2024-10-22"`

  - `"computer-use-2025-01-24"`

  - `"output-128k-2025-02-19"`

  - `"mcp-client-2025-04-04"`

  - `"mcp-client-2025-11-20"`

  - `"dev-full-thinking-2025-05-14"`

  - `"interleaved-thinking-2025-05-14"`

  - `"code-execution-2025-05-22"`

  - `"context-1m-2025-08-07"`

  - `"context-management-2025-06-27"`

  - `"model-context-window-exceeded-2025-08-26"`

  - `"fast-mode-2026-02-01"`

  - `"output-300k-2026-03-24"`

  - `"user-profiles-2026-03-24"`

  - `"user-profiles-2026-08-18"`

  - `"user-profiles-2026-09-04"`

  - `"advisor-tool-2026-03-01"`

  - `"managed-agents-2026-04-01"`

  - `"dreaming-2026-04-21"`

  - `"thinking-token-count-2026-05-13"`

  - `"server-side-fallback-2026-06-01"`

  - `"server-side-fallback-2026-07-01"`

  - `"fallback-credit-2026-06-01"`

  - `"fallback-credit-2026-07-01"`

  - `"agent-memory-2026-07-22"`

  - `"mid-conversation-tool-changes-2026-07-01"`

  - `"compact-2026-01-12"`

  - `"computer-use-2025-11-24"`

  - `"mcp-tunnels-2026-06-22"`

  - `"structured-outputs-2025-11-13"`

  - `"task-budgets-2026-03-13"`

  - `"thinking-display-updates-2026-08-18"`

  - `"mid-conversation-output-config-2026-07-01"`

  - `"thinking-binding-controls-2026-08-01"`

  - `"mid-conversation-system-clear-at-2026-08-21"`

  - `"compact-2026-09-04"`

  - `"inline-tools-2026-09-15"`

  - `"mcp-client-2026-09-15"`

  - `"ce-plugins-2026-09-01"`

  - `"spend-limit-reads-2026-09-26"`

  - `"telemetry-destinations-2026-08-11"`

  - `"webhooks-2026-10-07"`

  - `"admin-user-sign-out-2026-10-08"`

  - `"message-threads-2026-08-12"`

  - `"analytics-usage-cost-2026-08-24"`

  - `"experimental-claude-tag-2026-10-21"`

  - `"admin-ip-allowlist-2026-10-22"`

  - `"ce-claude-code-managed-settings-2026-10-06"`

  - `"ce-connectors-2026-09-16"`

  - `"ce-project-tags-2026-10-09"`

  - `"efs-2026-10-01"`

  - `"google-managed-data-controls-2026-09-01"`

  - `"mcp-client-2026-11-21"`

  - `"platform-efs-attestation-2026-11-05"`

  - `"resumption-2026-10-08"`

  - `"thinking-display-titles-2026-12-01"`

  - `"user-profiles-billing-2026-10-01"`

- `"anthropic-workspace-id": optional string`

  Optional header to select the Workspace for this request. The value is a Workspace ID (for example, `wrkspc_011CZkZaBF1tNoB5wlCeusgy`).

  Only needed for credentials that can act on more than one Workspace. A credential that belongs to a specific Workspace may omit it; if sent, it must match that Workspace.
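
The header rules above can be sketched as a small wrapper that always sends the required beta value and adds the Workspace header only when one is configured. The function name `tunnels_get` and the `WORKSPACE_ID` variable are hypothetical; the version and authorization headers are copied from the request example on this page.

```bash
# Hypothetical helper: send a GET request to a Tunnels API path.
# Usage: tunnels_get /v1/tunnels/TUNNEL_ID/certificates
tunnels_get() {
  url="https://api.anthropic.com$1"

  # Headers sent on every request, including the required beta value.
  set -- -H 'anthropic-version: 2026-10-21' \
         -H 'anthropic-beta: mcp-tunnels-2026-06-22' \
         -H "Authorization: Bearer $ANTHROPIC_API_KEY"

  # WORKSPACE_ID is a hypothetical variable; leave it unset to omit the header.
  if [ -n "${WORKSPACE_ID:-}" ]; then
    set -- "$@" -H "anthropic-workspace-id: $WORKSPACE_ID"
  fi

  curl -sS "$url" "$@"
}
```

Omitting the header by default suits a credential that belongs to a single Workspace, since it avoids sending a value that does not match.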

## Returns

- `data: array of BetaTunnelCertificate`

  List of certificates, ordered by `created_at` descending.

  - `type: "tunnel_certificate"`

  - `id: string`

    Unique identifier for the certificate, prefixed with `tcrt_`.

  - `archived_at: string or null`

    RFC 3339 datetime string indicating when the certificate was archived, or `null` if it is still in the trusted set.

    format: date-time

  - `created_at: string`

    RFC 3339 datetime string indicating when the certificate was registered.

    format: date-time

  - `expires_at: string or null`

    RFC 3339 datetime string indicating when the certificate expires, or `null` if it does not expire.

    format: date-time

  - `fingerprint: string`

    Lowercase hex SHA-256 fingerprint of the certificate's DER encoding.

  - `tunnel_id: string`

    ID of the tunnel the certificate is registered against.

- `next_page: string or null`

  Pagination cursor for the next page, or `null` if there are no more results.
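
To match a local certificate against a returned `fingerprint`, one option is to compute the same digest locally. This is a minimal sketch, assuming the certificate is stored as a PEM file and that GNU coreutils (`base64`, `sha256sum`) are available; the function name `cert_fingerprint` is hypothetical. The body of a PEM certificate is the Base64 form of its DER encoding, so decoding it yields the bytes to hash.

```bash
# Hypothetical helper: print the lowercase hex SHA-256 of a certificate's DER bytes.
# Assumes PEM input; only the first certificate in the file is used.
# Usage: cert_fingerprint FILE
cert_fingerprint() {
  # Keep only the Base64 lines between the first BEGIN and END markers.
  awk '/-----END CERTIFICATE-----/ { exit }
       in_cert { print }
       /-----BEGIN CERTIFICATE-----/ { in_cert = 1 }' "$1" |
    tr -d '\r' |        # tolerate CRLF line endings
    base64 -d |         # Base64 text to DER bytes
    sha256sum |         # lowercase hex digest followed by a filename field
    cut -d ' ' -f 1     # keep only the digest
}
```

Hashing the PEM file itself would produce a different value, because the fingerprint covers the DER bytes rather than the text encoding.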

## Example

```bash
curl "https://api.anthropic.com/v1/tunnels/$TUNNEL_ID/certificates" \
    -H 'anthropic-version: 2026-10-21' \
    -H 'anthropic-beta: mcp-tunnels-2026-06-22' \
    -H "Authorization: Bearer $ANTHROPIC_API_KEY"
```

### Response (200)

```json
{
  "data": [
    {
      "id": "id",
      "archived_at": "2019-12-27T18:11:19.117Z",
      "created_at": "2019-12-27T18:11:19.117Z",
      "expires_at": "2019-12-27T18:11:19.117Z",
      "fingerprint": "fingerprint",
      "tunnel_id": "tunnel_id",
      "type": "tunnel_certificate"
    }
  ],
  "next_page": "next_page"
}
```
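
A single response holds one page of results. The loop below is a minimal sketch of fetching every page by passing `next_page` back as `page` until it is `null`. It assumes `jq` is installed; the function name `list_all_certificates` and the `never` label are hypothetical.

```bash
# Hypothetical helper: print id, fingerprint, and expiry for every certificate.
# Assumes jq is installed. Usage: list_all_certificates TUNNEL_ID
list_all_certificates() {
  url="https://api.anthropic.com/v1/tunnels/$1/certificates"
  page=""
  while :; do
    # Request the largest allowed page, adding the cursor after the first call.
    set -- --data-urlencode "limit=1000"
    if [ -n "$page" ]; then
      set -- "$@" --data-urlencode "page=$page"
    fi

    # --fail makes curl exit non-zero on HTTP error responses.
    body=$(curl -sS --fail -G "$url" "$@" \
      -H 'anthropic-version: 2026-10-21' \
      -H 'anthropic-beta: mcp-tunnels-2026-06-22' \
      -H "Authorization: Bearer $ANTHROPIC_API_KEY") || return 1

    # One tab-separated row per certificate; "never" is a label for a null expiry.
    printf '%s\n' "$body" |
      jq -r '.data[] | [.id, .fingerprint, (.expires_at // "never")] | @tsv'

    # A null next_page yields an empty string, which ends the loop.
    page=$(printf '%s\n' "$body" | jq -r '.next_page // empty')
    [ -n "$page" ] || break
  done
}
```

The loop stops on the cursor rather than on the number of items returned, because `next_page` is the documented signal that no more results remain.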