---
title: List Tunnel Certificates
url: https://platform.claude.com/docs/en/api/beta/organization/mcp_tunnels/tunnel_certificates/list
---

# List Tunnel Certificates

**GET** `/v1/organizations/tunnels/{tunnel_id}/certificates`

**Deprecated.** This Admin API endpoint is superseded by `/v1/tunnels` on the Claude API and will be removed after a migration window. New integrations should use [`/v1/tunnels`](https://platform.claude.com/docs/en/api/beta/tunnels?sdk=http) with the `anthropic-beta: mcp-tunnels-2026-06-22` header and a Workload Identity Federation (WIF) token carrying the `workspace:manage_tunnels` scope. During the migration window, existing integrations continue to work with the `mcp-tunnels-2026-05-19` header and the `org:manage_tunnels` scope.

List the certificates registered on a tunnel.

Archived certificates are excluded unless `include_archived` is `true`.

## Path parameters

- `tunnel_id: string`

  ID of the Tunnel.

## Query parameters

- `include_archived: optional boolean`

  Include archived certificates in the results. Archived certificates are
  excluded by default.

  default: false

- `limit: optional number`

  Maximum number of certificates to return.

  default: 20, minimum: 1, maximum: 1000

- `page: optional string`

  A tunnel has at most two active certificates, so this list is not
  paginated.
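
The query parameters above can be combined into a request URL as in this minimal sketch. The `certificates_url` helper is hypothetical, and it assumes booleans are sent as the literal strings `true` and `false`. It omits `page` because the list is not paginated.

```bash
# Hypothetical helper: prints the list URL for a tunnel.
# Usage: certificates_url TUNNEL_ID [INCLUDE_ARCHIVED] [LIMIT]
certificates_url() {
  tunnel_id=$1
  include_archived=${2:-false}  # documented default; assumed to be sent as true/false
  limit=${3:-20}                # documented default

  # Reject anything that is not a whole number.
  case $limit in
    *[!0-9]*) echo "limit must be a whole number" >&2; return 1 ;;
  esac

  # Enforce the documented range of 1 to 1000.
  if [ "$limit" -lt 1 ] || [ "$limit" -gt 1000 ]; then
    echo "limit must be between 1 and 1000" >&2
    return 1
  fi

  printf '%s\n' "https://api.anthropic.com/v1/organizations/tunnels/${tunnel_id}/certificates?include_archived=${include_archived}&limit=${limit}"
}

# Build a URL that includes archived certificates, up to 50 results.
certificates_url tnl_01Hx9Kp2RtQvMn3sWbYdLcF8 true 50
```

Quote the result when passing it to `curl`, as in `curl "$(certificates_url "$TUNNEL_ID" true)"`, so the shell does not split the URL or treat `?` as a wildcard.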

## Headers

- `"anthropic-version": optional string`

  The version of the Claude API you want to use.

  For details, see [versioning and version history](https://platform.claude.com/docs/en/api/versioning?sdk=http).

- `"anthropic-beta": array of AnthropicBeta`

  This endpoint is in beta: requests must send `mcp-tunnels-2026-05-19` in this header. That value is not among the named values listed here, so it is passed as a plain `string`.

  - `string`

  - `"computer-use-2024-10-22"`

  - `"computer-use-2025-01-24"`

  - `"output-128k-2025-02-19"`

  - `"mcp-client-2025-04-04"`

  - `"mcp-client-2025-11-20"`

  - `"dev-full-thinking-2025-05-14"`

  - `"interleaved-thinking-2025-05-14"`

  - `"code-execution-2025-05-22"`

  - `"context-1m-2025-08-07"`

  - `"context-management-2025-06-27"`

  - `"model-context-window-exceeded-2025-08-26"`

  - `"fast-mode-2026-02-01"`

  - `"output-300k-2026-03-24"`

  - `"user-profiles-2026-03-24"`

  - `"user-profiles-2026-08-18"`

  - `"user-profiles-2026-09-04"`

  - `"advisor-tool-2026-03-01"`

  - `"managed-agents-2026-04-01"`

  - `"dreaming-2026-04-21"`

  - `"thinking-token-count-2026-05-13"`

  - `"server-side-fallback-2026-06-01"`

  - `"server-side-fallback-2026-07-01"`

  - `"fallback-credit-2026-06-01"`

  - `"fallback-credit-2026-07-01"`

  - `"agent-memory-2026-07-22"`

  - `"mid-conversation-tool-changes-2026-07-01"`

  - `"compact-2026-01-12"`

  - `"computer-use-2025-11-24"`

  - `"mcp-tunnels-2026-06-22"`

  - `"structured-outputs-2025-11-13"`

  - `"task-budgets-2026-03-13"`

  - `"thinking-display-updates-2026-08-18"`

  - `"mid-conversation-output-config-2026-07-01"`

  - `"thinking-binding-controls-2026-08-01"`

  - `"mid-conversation-system-clear-at-2026-08-21"`

  - `"compact-2026-09-04"`

  - `"inline-tools-2026-09-15"`

  - `"mcp-client-2026-09-15"`

  - `"ce-plugins-2026-09-01"`

  - `"spend-limit-reads-2026-09-26"`

  - `"telemetry-destinations-2026-08-11"`

  - `"webhooks-2026-10-07"`

  - `"admin-user-sign-out-2026-10-08"`

  - `"message-threads-2026-08-12"`

  - `"analytics-usage-cost-2026-08-24"`

  - `"experimental-claude-tag-2026-10-21"`

  - `"admin-ip-allowlist-2026-10-22"`

  - `"ce-claude-code-managed-settings-2026-10-06"`

  - `"ce-connectors-2026-09-16"`

  - `"ce-project-tags-2026-10-09"`

  - `"efs-2026-10-01"`

  - `"google-managed-data-controls-2026-09-01"`

  - `"mcp-client-2026-11-21"`

  - `"platform-efs-attestation-2026-11-05"`

  - `"resumption-2026-10-08"`

  - `"thinking-display-titles-2026-12-01"`

  - `"user-profiles-billing-2026-10-01"`

## Returns

- `data: array of BetaOrganizationTunnelCertificate`

  - `type: "tunnel_certificate"`

    Object type. Always `tunnel_certificate` for Tunnel Certificates.

    default: tunnel_certificate

  - `id: string`

    ID of the Tunnel Certificate.

  - `archived_at: string or null`

    RFC 3339 datetime string indicating when the certificate was archived, or
    `null` if it is not archived.

    format: date-time

  - `created_at: string`

    RFC 3339 datetime string indicating when the certificate was registered.

    format: date-time

  - `expires_at: string or null`

    RFC 3339 datetime string indicating when the certificate expires, or
    `null` if it does not expire.

    format: date-time

  - `fingerprint: string`

    The certificate's SHA-256 fingerprint, as a lowercase hex string.

  - `tunnel_id: string`

    ID of the Tunnel this certificate is registered against.

- `next_page: string or null`

  Opaque cursor for the next page, or `null` if there are no more results.
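
To check whether a local certificate matches a returned `fingerprint`, its fingerprint needs to be in the same lowercase hex form. This minimal sketch converts OpenSSL's colon-separated, uppercase output. It assumes the API computes the SHA-256 digest over the DER-encoded certificate, as OpenSSL does, and that the returned string has no separators, as in the sample response. Both function names are hypothetical.

```bash
# Hypothetical helper: reads an OpenSSL fingerprint line on stdin, drops the
# label up to "=", removes the colons, and lowercases the hex digits.
normalize_fingerprint() {
  sed 's/^.*=//' | tr -d ':' | tr '[:upper:]' '[:lower:]'
}

# Hypothetical helper: prints the SHA-256 fingerprint of a PEM certificate file.
# Assumption: the API hashes the DER encoding, matching OpenSSL's behavior.
local_fingerprint() {
  openssl x509 -in "$1" -noout -fingerprint -sha256 | normalize_fingerprint
}

# Shortened, illustrative input.
echo 'SHA256 Fingerprint=9F:86:D0:81' | normalize_fingerprint  # prints 9f86d081
```

For example, the output of `local_fingerprint cert.pem` (a placeholder file name) could be compared with each `fingerprint` in `data`.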

## Errors

Each code below is the value of `error.details.error_code` in the response body.

In addition to these codes, any method can return the general [HTTP errors](https://platform.claude.com/docs/en/api/errors?sdk=http).

- `sandbox_egress_restricted` (HTTP status 403)

  The request came from a Claude sandbox with restricted network access, and such sandboxes are not allowed to call this endpoint. Send the request from outside the sandbox, or from a sandbox with unrestricted network access.
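
A script may want to tell this error apart from other failures. This minimal sketch checks both the HTTP status and the `error_code` value. The `classify_response` helper and its labels are hypothetical, the sample body is abridged to the one documented field, and a text match stands in for a real JSON parser.

```bash
# Hypothetical helper: prints a short label for a status code and response body.
# Usage: classify_response STATUS BODY
classify_response() {
  status=$1
  body=$2
  # Text match on the error_code key; a JSON parser would be more robust.
  pattern='"error_code"[[:space:]]*:[[:space:]]*"sandbox_egress_restricted"'

  if [ "$status" = 200 ]; then
    echo ok
  elif [ "$status" = 403 ] && printf '%s\n' "$body" | grep -Eq "$pattern"; then
    echo sandbox_restricted  # resend from outside the restricted sandbox
  else
    echo other_error         # consult the general HTTP errors
  fi
}

# Assumption: abridged body; a real response may carry more fields.
classify_response 403 '{"error":{"details":{"error_code":"sandbox_egress_restricted"}}}'  # prints sandbox_restricted
```

Matching on `error_code` as well as the status matters because a 403 alone may have other causes.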

## Example

```bash
# Requires TUNNEL_ID and ANTHROPIC_API_KEY to be set in the environment.
curl "https://api.anthropic.com/v1/organizations/tunnels/$TUNNEL_ID/certificates" \
    -H 'anthropic-version: 2026-10-21' \
    -H 'anthropic-beta: mcp-tunnels-2026-05-19' \
    -H "Authorization: Bearer $ANTHROPIC_API_KEY"
```

### Response (200)

```json
{
  "data": [
    {
      "id": "tcrt_01JmWq4ZxnBvR7tKpY2sLdH9",
      "archived_at": "2024-11-01T23:59:27.427722Z",
      "created_at": "2024-10-30T23:58:27.427722Z",
      "expires_at": "2024-10-30T23:58:27.427722Z",
      "fingerprint": "9f86d081884c7d659a2feaa0c55ad015a3bf4f1b2b0b822cd15d6c15b0f00a08",
      "tunnel_id": "tnl_01Hx9Kp2RtQvMn3sWbYdLcF8",
      "type": "tunnel_certificate"
    }
  ],
  "next_page": "page_MjAyNS0wNS0xNFQwMDowMDowMFo="
}
```