---
title: List Tunnels
url: https://platform.claude.com/docs/en/api/beta/tunnels/list
---

# List Tunnels

**GET** `/v1/tunnels`

The Tunnels API is in research preview. It requires the `anthropic-beta: mcp-tunnels-2026-06-22` header and may change without a deprecation period. It supersedes the Admin API endpoints at `/v1/organizations/tunnels`, which remain available during a migration window.

Lists tunnels, ordered by creation time, newest first. Archived tunnels are excluded unless `include_archived` is `true`.

## Query parameters

- `include_archived: optional boolean`

  Whether to include archived tunnels in the results. Defaults to `false`.

- `limit: optional number`

  Maximum number of tunnels to return per page. Defaults to 20 and cannot exceed 1000.

  format: int32, maximum: 1000

- `page: optional string`

  Opaque pagination cursor, taken from the `next_page` field of a previous `list_tunnels` response.
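
A minimal sketch of sending these parameters in one request, reusing the URL and headers from the Example section. The `list_tunnels_page` function is a hypothetical helper, and serializing the boolean as the literal `true` or `false` is an assumption.

```bash
# Hypothetical helper: fetch a single page of tunnels.
# Usage: list_tunnels_page LIMIT INCLUDE_ARCHIVED [PAGE]
list_tunnels_page() {
  local limit="$1"
  local include_archived="$2"  # assumption: sent as the literal "true" or "false"
  local page="${3:-}"

  # Collect the query parameters in the positional arguments.
  set -- --data-urlencode "limit=$limit" \
    --data-urlencode "include_archived=$include_archived"

  # Send the cursor only when there is one; the first page needs none.
  if [ -n "$page" ]; then
    set -- "$@" --data-urlencode "page=$page"
  fi

  # -G appends the encoded parameters to the URL and issues a GET request.
  curl -sS -G https://api.anthropic.com/v1/tunnels "$@" \
    -H 'anthropic-version: 2026-10-21' \
    -H 'anthropic-beta: mcp-tunnels-2026-06-22' \
    -H "Authorization: Bearer $ANTHROPIC_API_KEY"
}
```

For example, `list_tunnels_page 50 true` requests up to 50 tunnels, including archived ones. Because the cursor is opaque, `--data-urlencode` is used so that any reserved characters in it are escaped.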

## Headers

- `"anthropic-version": optional string`

  The version of the Claude API you want to use.

  For details, see [versioning and version history](https://platform.claude.com/docs/en/api/versioning?sdk=http).

- `"anthropic-beta": optional array of AnthropicBeta`

  This endpoint is in beta: requests must send `mcp-tunnels-2026-06-22` in this header.

  - `string`

  - `"computer-use-2024-10-22"`

  - `"computer-use-2025-01-24"`

  - `"output-128k-2025-02-19"`

  - `"mcp-client-2025-04-04"`

  - `"mcp-client-2025-11-20"`

  - `"dev-full-thinking-2025-05-14"`

  - `"interleaved-thinking-2025-05-14"`

  - `"code-execution-2025-05-22"`

  - `"context-1m-2025-08-07"`

  - `"context-management-2025-06-27"`

  - `"model-context-window-exceeded-2025-08-26"`

  - `"fast-mode-2026-02-01"`

  - `"output-300k-2026-03-24"`

  - `"user-profiles-2026-03-24"`

  - `"user-profiles-2026-08-18"`

  - `"user-profiles-2026-09-04"`

  - `"advisor-tool-2026-03-01"`

  - `"managed-agents-2026-04-01"`

  - `"dreaming-2026-04-21"`

  - `"thinking-token-count-2026-05-13"`

  - `"server-side-fallback-2026-06-01"`

  - `"server-side-fallback-2026-07-01"`

  - `"fallback-credit-2026-06-01"`

  - `"fallback-credit-2026-07-01"`

  - `"agent-memory-2026-07-22"`

  - `"mid-conversation-tool-changes-2026-07-01"`

  - `"compact-2026-01-12"`

  - `"computer-use-2025-11-24"`

  - `"mcp-tunnels-2026-06-22"`

  - `"structured-outputs-2025-11-13"`

  - `"task-budgets-2026-03-13"`

  - `"thinking-display-updates-2026-08-18"`

  - `"mid-conversation-output-config-2026-07-01"`

  - `"thinking-binding-controls-2026-08-01"`

  - `"mid-conversation-system-clear-at-2026-08-21"`

  - `"compact-2026-09-04"`

  - `"inline-tools-2026-09-15"`

  - `"mcp-client-2026-09-15"`

  - `"ce-plugins-2026-09-01"`

  - `"spend-limit-reads-2026-09-26"`

  - `"telemetry-destinations-2026-08-11"`

  - `"webhooks-2026-10-07"`

  - `"admin-user-sign-out-2026-10-08"`

  - `"message-threads-2026-08-12"`

  - `"analytics-usage-cost-2026-08-24"`

  - `"experimental-claude-tag-2026-10-21"`

  - `"admin-ip-allowlist-2026-10-22"`

  - `"ce-claude-code-managed-settings-2026-10-06"`

  - `"ce-connectors-2026-09-16"`

  - `"ce-project-tags-2026-10-09"`

  - `"efs-2026-10-01"`

  - `"google-managed-data-controls-2026-09-01"`

  - `"mcp-client-2026-11-21"`

  - `"platform-efs-attestation-2026-11-05"`

  - `"resumption-2026-10-08"`

  - `"thinking-display-titles-2026-12-01"`

  - `"user-profiles-billing-2026-10-01"`

- `"anthropic-workspace-id": optional string`

  Selects the Workspace for this request. The value is a Workspace ID (for example, `wrkspc_011CZkZaBF1tNoB5wlCeusgy`).

  Only needed for credentials that can act on more than one Workspace. A credential that belongs to a specific Workspace may omit it; if sent, it must match that Workspace.
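
A minimal sketch of assembling these headers so that `anthropic-workspace-id` is sent only when a Workspace ID is supplied. The `list_tunnels_in_workspace` function is a hypothetical helper; the version and authorization headers are copied from the Example section.

```bash
# Hypothetical helper: list tunnels, optionally selecting a Workspace.
# Usage: list_tunnels_in_workspace [WORKSPACE_ID]
list_tunnels_in_workspace() {
  local workspace_id="${1:-}"

  # Headers sent on every request; the beta header is required by this endpoint.
  set -- -H 'anthropic-version: 2026-10-21' \
    -H 'anthropic-beta: mcp-tunnels-2026-06-22' \
    -H "Authorization: Bearer $ANTHROPIC_API_KEY"

  # Add the Workspace header only when an ID was passed in.
  if [ -n "$workspace_id" ]; then
    set -- "$@" -H "anthropic-workspace-id: $workspace_id"
  fi

  curl -sS https://api.anthropic.com/v1/tunnels "$@"
}
```

A credential that can act on several Workspaces would call `list_tunnels_in_workspace wrkspc_011CZkZaBF1tNoB5wlCeusgy`, while a credential that belongs to one Workspace can call it with no argument.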

## Returns

- `data: array of BetaTunnel`

  List of tunnels, ordered by `created_at` descending.

  - `type: "tunnel"`

  - `id: string`

    Unique identifier for the tunnel, prefixed with `tnl_`.

  - `archived_at: string or null`

    RFC 3339 datetime string indicating when the tunnel was archived. Null if it is not archived.

    format: date-time

  - `created_at: string`

    RFC 3339 datetime string indicating when the tunnel was created.

    format: date-time

  - `display_name: string or null`

    Human-readable name for the tunnel (1-255 characters). Null if unset or withheld.

  - `domain: string`

    Anthropic-assigned hostname for the tunnel. MCP server URLs whose host is a subdomain of this value are routed through the tunnel. Globally unique and never reused, even after the tunnel is archived.

- `next_page: string or null`

  Pagination cursor for the next page, or null if there are no more results. Pass it as the `page` query parameter to fetch that page.
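
The routing rule for `domain` can be approximated on the client to check which tunnel an MCP server URL would use. This is a minimal sketch, not the server's matching logic: `routes_through_tunnel` is a hypothetical helper, and the `example.com` hostnames are made up.

```bash
# Hypothetical helper: succeed if the URL's host is a subdomain of DOMAIN.
# Usage: routes_through_tunnel URL DOMAIN
routes_through_tunnel() {
  local host="${1#*://}"    # drop the scheme
  local domain="$2"
  host="${host%%[/?#]*}"    # drop the path, query, and fragment
  host="${host##*@}"        # drop any user info
  host="${host%%:*}"        # drop the port

  # A subdomain has a non-empty prefix and a dot before the domain.
  case "$host" in
    ?*."$domain") return 0 ;;
    *) return 1 ;;
  esac
}

# Made-up hostnames for illustration; this prints "routed".
if routes_through_tunnel https://mcp.abc.example.com/sse abc.example.com; then
  echo routed
fi
```

Requiring the dot before `domain` keeps a lookalike host such as `xabc.example.com` from matching `abc.example.com`.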

## Example

```bash
# List the first page of tunnels with the defaults (up to 20, archived excluded).
curl https://api.anthropic.com/v1/tunnels \
    -H 'anthropic-version: 2026-10-21' \
    -H 'anthropic-beta: mcp-tunnels-2026-06-22' \
    -H "Authorization: Bearer $ANTHROPIC_API_KEY"
```

### Response (200)

```json
{
  "data": [
    {
      "id": "id",
      "archived_at": "2019-12-27T18:11:19.117Z",
      "created_at": "2019-12-27T18:11:19.117Z",
      "display_name": "display_name",
      "domain": "domain",
      "type": "tunnel"
    }
  ],
  "next_page": "next_page"
}
```
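
To retrieve every tunnel, pass each response's `next_page` back as `page` until it is null. A minimal sketch of that loop follows; `list_all_tunnels` is a hypothetical helper, and it extracts the cursor with `jq`.

```bash
# Hypothetical helper: print the JSON body of every page, in order.
list_all_tunnels() {
  local page=""
  local body
  while :; do
    # Request the largest allowed page size to reduce round trips.
    set -- --data-urlencode "limit=1000"
    if [ -n "$page" ]; then
      set -- "$@" --data-urlencode "page=$page"
    fi

    # --fail makes curl exit non-zero on HTTP errors, which stops the loop.
    body=$(curl -sS --fail -G https://api.anthropic.com/v1/tunnels "$@" \
      -H 'anthropic-version: 2026-10-21' \
      -H 'anthropic-beta: mcp-tunnels-2026-06-22' \
      -H "Authorization: Bearer $ANTHROPIC_API_KEY") || return 1
    printf '%s\n' "$body"

    # A null value yields "".
    page=$(printf '%s\n' "$body" | jq -r '.next_page // empty')
    [ -n "$page" ] || break
  done
}
```

`list_all_tunnels | jq -r '.data[].id'` prints one tunnel ID per line.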