---
title: List Tunnels
url: https://platform.claude.com/docs/en/api/beta/organization/mcp_tunnels/list
---

# List Tunnels

**GET** `/v1/organizations/tunnels`

**Deprecated.** This Admin API endpoint is superseded by `/v1/tunnels` on the Claude API and will be removed after a migration window. New integrations should use [`/v1/tunnels`](https://platform.claude.com/docs/en/api/beta/tunnels?sdk=http) with the `anthropic-beta: mcp-tunnels-2026-06-22` header and a Workload Identity Federation (WIF) token carrying the `workspace:manage_tunnels` scope. During the migration window, existing integrations continue to work with the `anthropic-beta: mcp-tunnels-2026-05-19` header and the `org:manage_tunnels` scope.
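
A minimal sketch of what changes in a migration: the path, the beta header value, and the credential. It assumes that a `GET` on `/v1/tunnels` lists tunnels, that the WIF token is sent as a bearer token, and that the `anthropic-version` value from the Example section applies to both endpoints. The function names and the `WIF_TOKEN` variable are hypothetical.

```bash
# Hypothetical helper: deprecated Admin API endpoint (org:manage_tunnels scope).
list_tunnels_legacy() {
    curl -sS https://api.anthropic.com/v1/organizations/tunnels \
        -H 'anthropic-version: 2026-10-21' \
        -H 'anthropic-beta: mcp-tunnels-2026-05-19' \
        -H "Authorization: Bearer $ANTHROPIC_API_KEY"
}

# Hypothetical helper: replacement endpoint (workspace:manage_tunnels scope).
# Assumptions: GET lists tunnels, and the hypothetical WIF_TOKEN variable holds
# a WIF token that is accepted as a bearer token.
list_tunnels_current() {
    curl -sS https://api.anthropic.com/v1/tunnels \
        -H 'anthropic-version: 2026-10-21' \
        -H 'anthropic-beta: mcp-tunnels-2026-06-22' \
        -H "Authorization: Bearer $WIF_TOKEN"
}
```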

List the organization's tunnels.

Results span the caller's entire organization and are ordered by creation time
(newest first). Use `workspace_id` to filter to a single Workspace. Archived
tunnels are excluded unless `include_archived` is `true`.

## Query parameters

- `include_archived: optional boolean`

  Include archived tunnels in the results. Archived tunnels are excluded by
  default.

  default: false

- `limit: optional number`

  Maximum number of tunnels to return in a single page.

  default: 20, minimum: 1, maximum: 1000

- `page: optional string`

  Opaque pagination cursor from a previous response's `next_page`. Omit to
  fetch the first page.

- `workspace_id: optional string`

  Return only tunnels in this Workspace. Accepts a `wrkspc_`-prefixed
  Workspace ID; omit to list tunnels across all Workspaces.
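
The parameters above can be combined in one request. This sketch fetches the first page of tunnels for a single Workspace, archived ones included. It assumes booleans are sent as the literal `true`; the function name and the page size of 100 are illustrative choices.

```bash
# Hypothetical helper: first page of tunnels in one Workspace, including archived ones.
list_workspace_tunnels() {
    workspace_id="$1"

    # Reject values that lack the documented wrkspc_ prefix before sending a request.
    case "$workspace_id" in
        wrkspc_*) ;;
        *) echo "expected a wrkspc_-prefixed Workspace ID" >&2; return 1 ;;
    esac

    # -G moves the --data-urlencode pairs into the query string of a GET request.
    # Assumption: the boolean is serialized as the literal string "true".
    curl -sS -G https://api.anthropic.com/v1/organizations/tunnels \
        --data-urlencode "workspace_id=$workspace_id" \
        --data-urlencode 'include_archived=true' \
        --data-urlencode 'limit=100' \
        -H 'anthropic-version: 2026-10-21' \
        -H 'anthropic-beta: mcp-tunnels-2026-05-19' \
        -H "Authorization: Bearer $ANTHROPIC_API_KEY"
}
```

For example, `list_workspace_tunnels wrkspc_01AbCdEfGhJkLmNpQrStUvWx` uses the Workspace ID from the sample response.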

## Headers

- `"anthropic-version": optional string`

  The version of the Claude API you want to use.

  See the [versioning documentation](https://platform.claude.com/docs/en/api/versioning?sdk=http) for details and version history.

- `"anthropic-beta": array of AnthropicBeta`

  This endpoint is in beta: requests must send `mcp-tunnels-2026-05-19` in this header. That value is not among the named values below; it is accepted as a plain `string`.

  - `string`

  - `"computer-use-2024-10-22"`

  - `"computer-use-2025-01-24"`

  - `"output-128k-2025-02-19"`

  - `"mcp-client-2025-04-04"`

  - `"mcp-client-2025-11-20"`

  - `"dev-full-thinking-2025-05-14"`

  - `"interleaved-thinking-2025-05-14"`

  - `"code-execution-2025-05-22"`

  - `"context-1m-2025-08-07"`

  - `"context-management-2025-06-27"`

  - `"model-context-window-exceeded-2025-08-26"`

  - `"fast-mode-2026-02-01"`

  - `"output-300k-2026-03-24"`

  - `"user-profiles-2026-03-24"`

  - `"user-profiles-2026-08-18"`

  - `"user-profiles-2026-09-04"`

  - `"advisor-tool-2026-03-01"`

  - `"managed-agents-2026-04-01"`

  - `"dreaming-2026-04-21"`

  - `"thinking-token-count-2026-05-13"`

  - `"server-side-fallback-2026-06-01"`

  - `"server-side-fallback-2026-07-01"`

  - `"fallback-credit-2026-06-01"`

  - `"fallback-credit-2026-07-01"`

  - `"agent-memory-2026-07-22"`

  - `"mid-conversation-tool-changes-2026-07-01"`

  - `"compact-2026-01-12"`

  - `"computer-use-2025-11-24"`

  - `"mcp-tunnels-2026-06-22"`

  - `"structured-outputs-2025-11-13"`

  - `"task-budgets-2026-03-13"`

  - `"thinking-display-updates-2026-08-18"`

  - `"mid-conversation-output-config-2026-07-01"`

  - `"thinking-binding-controls-2026-08-01"`

  - `"mid-conversation-system-clear-at-2026-08-21"`

  - `"compact-2026-09-04"`

  - `"inline-tools-2026-09-15"`

  - `"mcp-client-2026-09-15"`

  - `"ce-plugins-2026-09-01"`

  - `"spend-limit-reads-2026-09-26"`

  - `"telemetry-destinations-2026-08-11"`

  - `"webhooks-2026-10-07"`

  - `"admin-user-sign-out-2026-10-08"`

  - `"message-threads-2026-08-12"`

  - `"analytics-usage-cost-2026-08-24"`

  - `"experimental-claude-tag-2026-10-21"`

  - `"admin-ip-allowlist-2026-10-22"`

  - `"ce-claude-code-managed-settings-2026-10-06"`

  - `"ce-connectors-2026-09-16"`

  - `"ce-project-tags-2026-10-09"`

  - `"efs-2026-10-01"`

  - `"google-managed-data-controls-2026-09-01"`

  - `"mcp-client-2026-11-21"`

  - `"platform-efs-attestation-2026-11-05"`

  - `"resumption-2026-10-08"`

  - `"thinking-display-titles-2026-12-01"`

  - `"user-profiles-billing-2026-10-01"`
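
Because `anthropic-beta` is an array, a request may carry more than one value. This sketch builds the header so that the required tunnels beta is always present, assuming multiple values are joined with commas in a single header line. The function name is hypothetical.

```bash
# Hypothetical helper: print an anthropic-beta header line that always starts
# with the value this endpoint requires, followed by any extra betas passed in.
# Assumption: multiple values are comma-separated in one header.
beta_header() {
    betas='mcp-tunnels-2026-05-19'
    for extra in "$@"; do
        betas="$betas,$extra"
    done
    printf 'anthropic-beta: %s\n' "$betas"
}

beta_header  # prints "anthropic-beta: mcp-tunnels-2026-05-19"
```

The result can be passed to curl as `-H "$(beta_header)"`.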

## Returns

- `data: array of BetaOrganizationTunnel`

  - `type: "tunnel"`

    Object type. Always `tunnel` for Tunnels.

    default: tunnel

  - `id: string`

    ID of the Tunnel.

  - `archived_at: string or null`

    RFC 3339 datetime string indicating when the Tunnel was archived, or
    `null` if it is not archived.

    format: date-time

  - `created_at: string`

    RFC 3339 datetime string indicating when the Tunnel was created.

    format: date-time

  - `display_name: string or null`

    Human-readable name for the Tunnel (1–255 characters), or `null` if unset or
    withheld.

  - `domain: string`

    Anthropic-assigned hostname for the Tunnel. MCP server URLs whose host is a
    subdomain of this value are routed through the Tunnel. Globally unique and
    never reused, even after the Tunnel is archived.

  - `workspace_id: string or null`

    ID of the Workspace this Tunnel belongs to. May be `null` for a Tunnel in
    the default Workspace. A Tunnel never moves to another Workspace.

- `next_page: string or null`

  Opaque cursor for the next page, or `null` if there are no more results.
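
The routing rule for `domain` can be approximated locally to check whether an MCP server URL would go through a given Tunnel. This is a sketch of the documented rule, not the server's matching logic: it assumes a lowercase host with no user info, and that the bare `domain` does not count as its own subdomain. The function name and the `docs` label are hypothetical.

```bash
# Hypothetical helper: succeed if the URL's host is a subdomain of the Tunnel domain.
# Assumptions: lowercase host, no user info, bare domain does not match.
routes_through_tunnel() {
    url="$1"
    domain="$2"
    host="${url#*://}"       # drop the scheme
    host="${host%%[/?#]*}"   # drop the path, query, and fragment
    host="${host%%:*}"       # drop the port
    case "$host" in
        ?*".$domain") return 0 ;;  # at least one character before ".<domain>"
        *) return 1 ;;
    esac
}

# "docs" is a hypothetical subdomain label.
if routes_through_tunnel 'https://docs.a1b2c3d4.tunnel.anthropic.com/mcp' \
        'a1b2c3d4.tunnel.anthropic.com'; then
    echo routed  # prints "routed"
fi
```

Matching on `.` plus the domain, rather than on the domain alone, keeps a host such as `xa1b2c3d4.tunnel.anthropic.com` from matching by suffix.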

## Errors

Any method can also return the general [HTTP errors](https://platform.claude.com/docs/en/api/errors?sdk=http).

Each code below is the value of `error.details.error_code` in the response body.

- `sandbox_egress_restricted` (HTTP status 403)

  The request came from a Claude sandbox with restricted network access, and such sandboxes cannot call this endpoint. Send the request from outside the sandbox, or from a sandbox with unrestricted network access.
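
A minimal sketch of separating this error from other failures. To avoid a JSON parser dependency, it looks for the code as a substring of the body instead of reading `error.details.error_code` directly. The function name and exit statuses are hypothetical conventions.

```bash
# Hypothetical helper. Exit statuses (an illustrative convention):
#   0 = success, 2 = sandbox_egress_restricted, 1 = any other failure.
list_tunnels_checked() {
    # -w appends the HTTP status code on its own line after the body.
    response=$(curl -sS -w '\n%{http_code}' \
        https://api.anthropic.com/v1/organizations/tunnels \
        -H 'anthropic-version: 2026-10-21' \
        -H 'anthropic-beta: mcp-tunnels-2026-05-19' \
        -H "Authorization: Bearer $ANTHROPIC_API_KEY") || return 1
    http_status=$(printf '%s\n' "$response" | tail -n 1)
    body=$(printf '%s\n' "$response" | sed '$d')

    # Simplification: substring match on the body rather than a JSON field lookup.
    case "$http_status:$body" in
        200:*)
            printf '%s\n' "$body" ;;
        403:*'"sandbox_egress_restricted"'*)
            echo "restricted sandbox: send this request from elsewhere" >&2
            return 2 ;;
        *)
            printf 'HTTP %s: %s\n' "$http_status" "$body" >&2
            return 1 ;;
    esac
}
```

Where `jq` is available, `jq -r '.error.details.error_code'` reads the exact field instead.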

## Example

```bash
curl https://api.anthropic.com/v1/organizations/tunnels \
    -H 'anthropic-version: 2026-10-21' \
    -H 'anthropic-beta: mcp-tunnels-2026-05-19' \
    -H "Authorization: Bearer $ANTHROPIC_API_KEY"
```

### Response (200)

```json
{
  "data": [
    {
      "id": "tnl_01Hx9Kp2RtQvMn3sWbYdLcF8",
      "archived_at": "2024-11-01T23:59:27.427722Z",
      "created_at": "2024-10-30T23:58:27.427722Z",
      "display_name": "Production",
      "domain": "a1b2c3d4.tunnel.anthropic.com",
      "type": "tunnel",
      "workspace_id": "wrkspc_01AbCdEfGhJkLmNpQrStUvWx"
    }
  ],
  "next_page": "page_MjAyNS0wNS0xNFQwMDowMDowMFo="
}
```
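
A non-null `next_page`, as in this response, means more results remain. The loop below sketches cursor pagination: pass each cursor back as `page` until `next_page` is `null`. It extracts the cursor with `sed`, assuming the cursor contains no escaped quotes; the function name is hypothetical.

```bash
# Hypothetical helper: print the raw JSON body of every page, in order.
list_all_tunnels() {
    cursor=''
    while :; do
        # Omit page on the first request; send the previous cursor afterward.
        if [ -n "$cursor" ]; then
            set -- --data-urlencode "page=$cursor"
        else
            set --
        fi

        # --fail makes curl exit non-zero on HTTP errors, which stops the loop.
        body=$(curl -sS --fail -G https://api.anthropic.com/v1/organizations/tunnels \
            --data-urlencode 'limit=1000' "$@" \
            -H 'anthropic-version: 2026-10-21' \
            -H 'anthropic-beta: mcp-tunnels-2026-05-19' \
            -H "Authorization: Bearer $ANTHROPIC_API_KEY") || return 1
        printf '%s\n' "$body"

        # A null next_page is unquoted, so it does not match and cursor is empty.
        # Assumption: the cursor contains no escaped quotes.
        cursor=$(printf '%s\n' "$body" | sed -n 's/.*"next_page": *"\([^"]*\)".*/\1/p')
        [ -n "$cursor" ] || break
    done
}
```

The cursor is opaque, so it is passed back unchanged; `--data-urlencode` escapes characters such as the trailing `=` in the sample value.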