---
title: List User Activity
url: https://platform.claude.com/docs/en/api/beta/organization/analytics/users/list
---

# List User Activity

**GET** `/v1/organizations/analytics/users`

Get per-user activity for a given day or date range, with cursor-based pagination.

Returns activity metrics for each user in the organization, sorted by email
address by default. Use `group_by[]` for per-RBAC-group aggregates, or `filter[]` to
scope results to specific members, groups, or a chat project. Available
to organizations on a Claude Enterprise plan. Requires an API key with
the `read:analytics` scope.
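
A minimal sketch of a request for one day of per-group aggregates. The function name `list_group_activity` is hypothetical; the URL, header values, and `ANTHROPIC_API_KEY` variable are taken from this page's example request.

```bash
# Hypothetical helper: fetch one UTC day of activity, aggregated per RBAC group.
# Assumes ANTHROPIC_API_KEY holds a key with the read:analytics scope.
list_group_activity() {
  # -G sends the --data-urlencode pairs as query parameters on a GET request.
  curl -sS -G https://api.anthropic.com/v1/organizations/analytics/users \
    -H 'anthropic-version: 2026-10-21' \
    -H "Authorization: Bearer $ANTHROPIC_API_KEY" \
    --data-urlencode "date=$1" \
    --data-urlencode 'group_by[]=rbac_group_id'
}

# Usage: list_group_activity 2026-03-02
```

Dropping the `group_by[]` pair would return one row per member instead.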

## Query parameters

- `date: optional string`

  UTC date in YYYY-MM-DD format. The day to get user activity for; no earlier than 2026-01-01. Data is typically available with a 1-day lag (this varies by query; the error for a too-recent date names the latest available day) and may be revised by a few percent over the following days.

  format: date

- `ending_date: optional string`

  UTC date in YYYY-MM-DD format. End of the date range (exclusive); valid only with `starting_date`, and at most 366 days after it. Data is typically available with a 1-day lag (this varies by query; the error for a too-recent date names the latest available day), so this can be at most today. When omitted, it defaults to today, resolved once when the first page is served and reused for the rest of the pagination sequence.

  format: date

- `"filter[]": optional array of string`

  Filters as `dimension:value`, e.g. `filter[]=rbac_group_id:{id}`. Repeat the parameter to combine filters: values within one dimension are combined with OR, and different dimensions are combined with AND. Supported dimensions on this endpoint: `project_id`, `rbac_group_id`, `user_id`. An unsupported dimension returns 400. At most 100 entries.

  Value forms: `project_id` takes a tagged project id (`claude_proj_...`). `rbac_group_id` takes the tagged id (`rbac_group_...`, as emitted in responses and by the spend-limits API) or a bare group UUID, and matches users who held the group at any point during each covered UTC day (time-of-usage attribution). `user_id` takes a tagged user id (`user_...`), as emitted in responses.

  A `project_id` filter limits each member's row to their claude.ai chat activity in that project and cannot be combined with `group_by[]` or an `rbac_group_id` filter. On these rows, every count in `chat_cowork_unified_metrics.sessions` is 0, because sessions are not measured per project. On any day a member sent a chat message in Chat and Cowork unified, all of that member's project activity for the day is counted in `chat_cowork_unified_metrics.chat` instead of `chat_metrics`.

  maxItems: 100

- `"group_by[]": optional array of BetaAnalyticsUserGroupBy`

  Dimensions to break results out by (e.g. `group_by[]=rbac_group_id`). Supported on this endpoint: `rbac_group_id`. An unsupported dimension returns 400. At most 100 entries.

  Rows are already per-member, so the one supported grouping aggregates them per RBAC group instead. Grouped rows carry the requested dimension values as additional fields and paginate like ungrouped responses via `next_page`. `rbac_group_id` attributes a user to every group they held at any point during each covered UTC day, so grouped rows are not an exclusive partition and can sum to more than the org-level totals.

  maxItems: 100

- `limit: optional number`

  Number of results per page (1-1000, default 100).

  minimum: 1, maximum: 1000

- `order: optional BetaAnalyticsOrder`

  Sort direction: `asc` or `desc`. Applies to `order_by`, or to the endpoint's default sort field when `order_by` is omitted. Defaults to `asc` for the default sort field and to `desc` when `order_by` names a metric (a top-N ranking).

  - `"asc"`

  - `"desc"`

- `order_by: optional string`

  Sort field. The default is `email_address`. An unsupported value returns 400.

  Supported on this endpoint: `email_address`, `chat_cowork_unified_metrics.chat.message_count`, `chat_cowork_unified_metrics.sessions.action_count`, `chat_cowork_unified_metrics.sessions.artifacts_created_count`, `chat_cowork_unified_metrics.sessions.file_edit_count`, `chat_cowork_unified_metrics.sessions.message_count`, `chat_metrics.distinct_skills_used_count`, `chat_metrics.message_count`, `claude_code_metrics.core_metrics.artifacts_created_count`, `claude_code_metrics.core_metrics.commit_count`, `claude_code_metrics.core_metrics.distinct_session_count`, `claude_code_metrics.core_metrics.lines_of_code.added_count`, `claude_code_metrics.core_metrics.lines_of_code.removed_count`, `claude_code_metrics.core_metrics.pull_request_count`, `cowork_metrics.action_count`, `cowork_metrics.artifacts_created_count`, `cowork_metrics.distinct_connectors_used_count`, `cowork_metrics.distinct_plugins_used_count`, `cowork_metrics.distinct_session_count`, `cowork_metrics.file_edit_count`, `cowork_metrics.message_count`, `design_metrics.distinct_projects_used_count`, `design_metrics.distinct_session_count`, `design_metrics.message_count`, `last_activity_date`, `office_metrics.excel.distinct_session_count`, `office_metrics.excel.message_count`, `office_metrics.outlook.distinct_session_count`, `office_metrics.outlook.message_count`, `office_metrics.powerpoint.distinct_session_count`, `office_metrics.powerpoint.message_count`, `office_metrics.word.distinct_session_count`, `office_metrics.word.message_count`, `web_search_count`.

  Sending `email_address`, or sending `order` without `order_by`, returns 400 if the request also has `group_by[]`. `last_activity_date` can be used only with `starting_date`. The `chat_cowork_unified_metrics` values can be used only where Chat and Cowork unified is available. With a `project_id` filter, the only metrics supported are `chat_metrics.message_count`, `chat_cowork_unified_metrics.chat.message_count`, and `last_activity_date`.

- `page: optional string`

  Opaque cursor from a previous response's `next_page` field.

- `starting_date: optional string`

  UTC date in YYYY-MM-DD format. Start of a date range (inclusive); no earlier than 2026-01-01. Use either `date` or `starting_date`, not both.

  Enables rollup mode: one row per entity, aggregated over the whole range. Addable counters are summed across days. A distinct count is never summed where summing could double-count: its range value is recomputed exactly over the window, approximated (typical error under 2%), null, or, for the creation-event counts whose per-day values cannot overlap, a per-day sum that is itself exact. Each field's own description says which applies.

  Data is typically available with a 1-day lag (this varies by query; the error for a too-recent date names the latest available day) and may be revised by a few percent over the following days.

  format: date
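
The `filter[]` rules above can be checked client-side before a request is sent. A minimal sketch: the function name `list_filtered_activity` and the ids in the usage line are hypothetical, and the URL and headers are taken from this page's example request.

```bash
# Hypothetical helper: fetch one day of activity with dimension:value filters.
# Arguments: a UTC date, then zero or more filters.
list_filtered_activity() {
  local day="$1" has_project=0 has_group=0 f
  shift
  [ "$#" -le 100 ] || { echo 'at most 100 filters' >&2; return 1; }

  for f in "$@"; do
    case "$f" in
      project_id:*)    has_project=1 ;;
      rbac_group_id:*) has_group=1 ;;
      user_id:*)       ;;
      *) echo "unsupported dimension: $f" >&2; return 1 ;;
    esac
    # Append the curl arguments for this filter, then drop the raw filter.
    set -- "$@" --data-urlencode "filter[]=$f"
    shift
  done

  # project_id cannot be combined with an rbac_group_id filter.
  if [ "$has_project" = 1 ] && [ "$has_group" = 1 ]; then
    echo 'project_id and rbac_group_id cannot be combined' >&2
    return 1
  fi

  curl -sS -G https://api.anthropic.com/v1/organizations/analytics/users \
    -H 'anthropic-version: 2026-10-21' \
    -H "Authorization: Bearer $ANTHROPIC_API_KEY" \
    --data-urlencode "date=$day" "$@"
}

# Usage (placeholder ids): (user A OR user B) AND member of the group
# list_filtered_activity 2026-03-02 user_id:user_A user_id:user_B rbac_group_id:rbac_group_X
```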
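
Because `starting_date` is inclusive and `ending_date` is exclusive, the number of covered days is their difference. A minimal sketch of that arithmetic and the documented bounds: `day_number` and `check_range` are hypothetical names, and the "at most today" limit is left to the server.

```bash
# Hypothetical helper: convert YYYY-MM-DD to a serial Gregorian day number.
day_number() {
  printf '%s\n' "$1" | awk -F- '{
    y = $1 + 0; m = $2 + 0
    if (m < 3) { y--; m += 12 }   # count years from March so leap days fall last
    print 365 * y + int(y / 4) - int(y / 100) + int(y / 400) + int((153 * (m - 3) + 2) / 5) + $3
  }'
}

# Hypothetical helper: print the covered day count, or fail if out of bounds.
check_range() {
  local start end span
  start=$(day_number "$1")
  end=$(day_number "$2")
  span=$((end - start))
  if [ "$start" -lt "$(day_number 2026-01-01)" ]; then
    echo 'starting_date is earlier than 2026-01-01' >&2
    return 1
  fi
  # 366 is the documented maximum.
  if [ "$span" -gt 366 ]; then
    echo 'ending_date must be at most 366 days after starting_date' >&2
    return 1
  fi
  echo "$span"
}

check_range 2026-03-01 2026-04-01   # prints 31: all of March, without April 1
```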
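
A small sketch of why `group_by[]=rbac_group_id` rows can sum above org-level totals. The function name `compare_totals`, the input format, and the two sample rows are invented for illustration and are not API output.

```bash
# Hypothetical input: one line per user with a message count and the
# comma-separated groups that user held during the day.
compare_totals() {
  awk '{
    org += $2                                        # each user counts once org-wide
    n = split($3, held, ",")
    for (i = 1; i <= n; i++) group[held[i]] += $2    # and once per group held
  } END {
    for (g in group) grouped += group[g]
    printf "org=%d grouped=%d\n", org, grouped
  }'
}

# Made-up rows: user_a held two groups, so their 10 messages appear in both.
printf '%s\n' 'user_a 10 eng,design' 'user_b 5 eng' | compare_totals   # prints org=15 grouped=25
```

For an org-wide figure, summing ungrouped per-member rows avoids this overlap.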

## Headers

- `"anthropic-version": optional string`

  The version of the Claude API you want to use.

  Read more about [versioning and the version history](https://platform.claude.com/docs/en/api/versioning?sdk=http).

## Returns

- `data: array of BetaAnalyticsUserActivity`

  - `chat_metrics: BetaAnalyticsChatMetrics`

    Claude.ai activity metrics for a single user on a given day.

    - `connectors_used_count: number`

      Number of MCP connector invocations.

    - `distinct_artifacts_created_count: number`

      Number of distinct artifacts created. Exact in date-range mode: a creation belongs to exactly one day, so the per-day counts never overlap and their sum over the window is the exact count of distinct creations in it.

    - `distinct_connectors_used_count: number or null`

      Distinct claude.ai connectors this user used. Excludes calls whose connector could not be identified and all calls from organizations with zero data retention. Approximate (typical error <2%) in date-range mode. Null on aggregated rows where a distinct count cannot be computed.

    - `distinct_conversation_count: number or null`

      Number of distinct conversations the user participated in. Approximate (typical error <2%) in date-range mode. Null on aggregated rows where a distinct count cannot be computed.

    - `distinct_files_uploaded_count: number or null`

      Number of distinct files linked to the user. This includes files they upload and images Claude's tools return while it works, but usually not files Claude delivers to them in Chat. An image or PDF uploaded to a chat while code execution and file creation is on often counts as two files. Long text pasted into Chat usually counts as one file. Approximate (typical error <2%) in date-range mode. Null on aggregated rows where a distinct count cannot be computed.

    - `distinct_projects_created_count: number`

      Number of distinct projects created. Exact in date-range mode: a creation belongs to exactly one day, so the per-day counts never overlap and their sum over the window is the exact count of distinct creations in it.

    - `distinct_projects_used_count: number or null`

      Number of distinct projects used. Approximate (typical error <2%) in date-range mode. Null on aggregated rows where a distinct count cannot be computed.

    - `distinct_shared_artifacts_viewed_count: number or null`

      Number of distinct shared artifacts the user viewed. Approximate (typical error <2%) in date-range mode. Null on aggregated rows where a distinct count cannot be computed.

    - `distinct_skills_used_count: number or null`

      Number of distinct skills used. Approximate (typical error <2%) in date-range mode. Null on aggregated rows where a distinct count cannot be computed.

    - `message_count: number`

      Number of messages sent.

    - `shared_conversations_viewed_count: number`

      Number of times the user opened a shared conversation in a project.

    - `thinking_message_count: number`

      Number of messages that used extended thinking.

  - `claude_apps_tagged_request_count: number or null`

    Number of the user's requests to Claude models that ran under a tag, across all products. A request in a project counts if the project has a tag. Any other request counts if its chat or session has one. A recent day's count can still grow. Null if tags aren't available to the organization, the date range is over 31 days, rows are grouped, the request filters by `rbac_group_id` or `project_id`, or the counts can't be read.

  - `claude_code_metrics: BetaAnalyticsClaudeCodeMetrics`

    Claude Code activity metrics for a single user on a given day.

    - `core_metrics: BetaAnalyticsCoreCodeMetrics`

      Core Claude Code activity metrics for a single user on a given day.

      - `artifacts_created_count: number`

        Number of artifacts created in Claude Code sessions: an artifact counts once, on the day a session first saves it. Counted from 2026-08-17; 0 on earlier days. Exact in date-range mode: a creation belongs to exactly one day, so the per-day counts never overlap and their sum over the window is the exact count of distinct creations in it.

      - `commit_count: number`

        Number of commits made via Claude Code.

      - `distinct_session_count: number or null`

        Number of distinct Claude Code sessions. On aggregated rows and in date-range mode, this is the sum of per-day distinct counts. A session almost never spans more than one UTC day, so in practice the sum is the true distinct count.

      - `lines_of_code: BetaAnalyticsLinesOfCode`

        Lines of code added and removed via Claude Code.

        - `added_count: number`

          Lines of code added.

        - `removed_count: number`

          Lines of code removed.

      - `pull_request_count: number`

        Number of pull requests created via Claude Code.

    - `tool_actions: BetaAnalyticsToolActions`

      Per-tool accepted/rejected counts for Claude Code file modification tools.

      - `edit_tool: BetaAnalyticsToolActionCounts`

        Accepted/rejected counts for a single Claude Code tool type.

        - `accepted_count: number`

          Number of tool proposals accepted.

        - `rejected_count: number`

          Number of tool proposals rejected.

      - `multi_edit_tool: BetaAnalyticsToolActionCounts`

        Accepted/rejected counts for a single Claude Code tool type.

      - `notebook_edit_tool: BetaAnalyticsToolActionCounts`

        Accepted/rejected counts for a single Claude Code tool type.

      - `write_tool: BetaAnalyticsToolActionCounts`

        Accepted/rejected counts for a single Claude Code tool type.

  - `connector_file_download_count: number or null`

    Number of completed connector file downloads by the user, into any product. File content that a connector takes or returns inside a tool call does not count, which excludes the Google Drive, Gmail, and Microsoft 365 connectors. A transfer on a day when the user had no other activity is not reported. Null if the organization has a customer-managed encryption key, the row is filtered by project, no covered day was measured, or the value cannot be read for the request. Counted from 2026-12-14; a date range that starts earlier covers only the days from that date on.

  - `connector_file_upload_count: number or null`

    Number of completed connector file uploads by the user, from any product. File content that a connector takes or returns inside a tool call does not count, which excludes the Google Drive, Gmail, and Microsoft 365 connectors. A transfer on a day when the user had no other activity is not reported. Null if the organization has a customer-managed encryption key, the row is filtered by project, no covered day was measured, or the value cannot be read for the request. Counted from 2026-12-14; a date range that starts earlier covers only the days from that date on.

  - `cowork_metrics: BetaAnalyticsCoworkMetrics`

    Cowork activity metrics for a single user on a given day.

    - `action_count: number`

      Number of tool actions completed in Cowork sessions.

    - `artifacts_created_count: number`

      Number of artifacts created in Cowork sessions: an artifact counts once, on the day a session first saves it. Counted from 2026-08-17; 0 on earlier days. Exact in date-range mode: a creation belongs to exactly one day, so the per-day counts never overlap and their sum over the window is the exact count of distinct creations in it.

    - `connectors_used_count: number`

      Total number of connector invocations in Cowork sessions.

    - `dispatch_turn_count: number`

      Number of Dispatch (background agent) turns completed.

    - `distinct_connectors_used_count: number or null`

      Number of distinct connectors used in Cowork sessions. Approximate (typical error <2%) in date-range mode. Null on aggregated rows where a distinct count cannot be computed.

    - `distinct_plugins_used_count: number or null`

      Number of distinct plugins used in Cowork sessions. Null while Cowork plugin-use metrics are not enabled for this organization. Approximate (typical error <2%) in date-range mode. Null on aggregated rows where a distinct count cannot be computed.

    - `distinct_session_count: number or null`

      Number of distinct Cowork sessions. Approximate (typical error <2%) in date-range mode. Null on aggregated rows where a distinct count cannot be computed.

    - `distinct_skills_used_count: number or null`

      Number of distinct skills used in Cowork sessions. Approximate (typical error <2%) in date-range mode. Null on aggregated rows where a distinct count cannot be computed.

    - `edit_tool_count: number or null`

      Number of successful Edit tool calls in Cowork sessions. Null while the file-edit metrics are not enabled for this organization.

    - `file_edit_count: number or null`

      Number of successful file-edit tool calls (Edit, MultiEdit, Write, NotebookEdit) in Cowork sessions. Null, never 0, while the file-edit metrics are not enabled for this organization.

    - `message_count: number`

      Number of messages sent in Cowork sessions.

    - `multi_edit_tool_count: number or null`

      Number of successful MultiEdit tool calls in Cowork sessions. Null while the file-edit metrics are not enabled for this organization.

    - `notebook_edit_tool_count: number or null`

      Number of successful NotebookEdit tool calls in Cowork sessions. Null while the file-edit metrics are not enabled for this organization.

    - `plugins_used_count: number or null`

      Total number of plugin invocations in Cowork sessions. Null while Cowork plugin-use metrics are not enabled for this organization.

    - `sessions_with_file_edits_count: number or null`

      Number of distinct Cowork sessions with at least one successful file-edit tool call. Null while the file-edit metrics are not enabled for this organization. Approximate (typical error <2%) in date-range mode. Null on aggregated rows where a distinct count cannot be computed.

    - `skills_used_count: number`

      Total number of skill invocations in Cowork sessions.

    - `write_tool_count: number or null`

      Number of successful Write tool calls in Cowork sessions. Null while the file-edit metrics are not enabled for this organization.

  - `design_metrics: BetaAnalyticsDesignMetrics`

    Claude Design activity metrics for a single user on a given day.

    - `distinct_projects_created_count: number`

      Number of distinct Claude Design projects created. Exact in date-range mode: a creation belongs to exactly one day, so the per-day counts never overlap and their sum over the window is the exact count of distinct creations in it.

    - `distinct_projects_used_count: number or null`

      Number of distinct Claude Design projects the user worked in. Approximate (typical error <2%) in date-range mode. Null on aggregated rows where a distinct count cannot be computed.

    - `distinct_session_count: number or null`

      Number of distinct Claude Design sessions. Approximate (typical error <2%) in date-range mode. Null on aggregated rows where a distinct count cannot be computed.

    - `message_count: number`

      Number of messages sent in Claude Design sessions.

  - `distinct_user_count: number or null`

    Number of distinct active users represented by this row. Only set for grouped rollups (`group_by[]`); null for per-user rows. In date-range mode, recomputed as an exact distinct count of the group's active members over the requested window, never a sum of per-day values.

  - `office_metrics: BetaAnalyticsOfficeMetrics`

    Office Agent activity metrics for a single user on a given day, broken out by Office product.

    - `excel: BetaAnalyticsOfficeProductMetrics`

      Office Agent activity metrics for a single user on a given day within one Office product.

      - `connectors_used_count: number`

        Number of MCP connector invocations.

      - `distinct_connectors_used_count: number or null`

        Number of distinct MCP connectors used. Approximate (typical error <2%) in date-range mode. Null on aggregated rows where a distinct count cannot be computed.

      - `distinct_session_count: number or null`

        Number of distinct Office Agent sessions. Approximate (typical error <2%) in date-range mode. Null on aggregated rows where a distinct count cannot be computed.

      - `distinct_skills_used_count: number or null`

        Number of distinct skills used. Approximate (typical error <2%) in date-range mode. Null on aggregated rows where a distinct count cannot be computed.

      - `message_count: number`

        Number of messages sent.

      - `skills_used_count: number`

        Number of skill invocations.

    - `outlook: BetaAnalyticsOfficeProductMetrics`

      Office Agent activity metrics for a single user on a given day within one Office product.

    - `powerpoint: BetaAnalyticsOfficeProductMetrics`

      Office Agent activity metrics for a single user on a given day within one Office product.

    - `word: BetaAnalyticsOfficeProductMetrics`

      Office Agent activity metrics for a single user on a given day within one Office product.

  - `science_metrics: BetaAnalyticsScienceMetrics`

    Claude Science activity metrics for a single user on a given day.

    - `delegation_count: number`

      Number of delegations (handoffs to a specialized agent) in Claude Science sessions.

    - `distinct_session_count: number or null`

      Number of distinct Claude Science sessions. Approximate (typical error <2%) in date-range mode. Null on aggregated rows where a distinct count cannot be computed.

    - `message_count: number`

      Number of messages sent in Claude Science sessions.

    - `remote_compute_job_count: number`

      Number of remote compute jobs launched from Claude Science sessions.

    - `skills_used_count: number`

      Total number of skill invocations in Claude Science sessions.

  - `user: BetaAnalyticsUser or null`

    The user this row describes. Null on rows aggregated across users.

    - `type: "user"`

      Object type. Always `user`.

      default: user

    - `id: string`

      Tagged user identifier (e.g. `user_...`).

    - `email_address: string`

      Email address of the user.

  - `web_search_count: number`

    Number of web searches performed.

  - `chat_cowork_unified_metrics: optional BetaAnalyticsChatCoworkUnifiedMetrics or null`

    Activity recorded while the member had Chat and Cowork unified (Cowork's features inside claude.ai chat) turned on, split into `chat` (chat activity) and `sessions` (Cowork activity). Omitted from the response where Chat and Cowork unified is not available.

    - `chat: BetaAnalyticsChatCoworkUnifiedChatMetrics`

      Chat activity recorded while members had Chat and Cowork unified turned
      on.

      - `connectors_used_count: number`

        Same measure as `chat_metrics.connectors_used_count`, for activity recorded while members had Chat and Cowork unified turned on.

      - `distinct_artifacts_created_count: number`

        Same measure as `chat_metrics.distinct_artifacts_created_count`, for activity recorded while members had Chat and Cowork unified turned on. Exact in date-range mode: a creation belongs to exactly one day, so the per-day counts never overlap and their sum over the window is the exact count of distinct creations in it.

      - `distinct_connectors_used_count: number or null`

        Same measure as `chat_metrics.distinct_connectors_used_count`, for activity recorded while members had Chat and Cowork unified turned on. Approximate (typical error <2%) in date-range mode. Null on aggregated rows where a distinct count cannot be computed.

      - `distinct_conversation_count: number or null`

        Number of distinct chat conversations the user participated in while they had Chat and Cowork unified turned on. A chat can be left out on a day when all its messages count in `sessions.message_count`. Approximate (typical error <2%) in date-range mode. Null on aggregated rows where a distinct count cannot be computed.

      - `distinct_files_uploaded_count: number or null`

        Number of distinct files linked to the user while they had Chat and Cowork unified turned on, such as files they upload and images Claude's tools return while it works. Unlike `chat_metrics.distinct_files_uploaded_count`, it often includes files Claude delivers to them in Chat. Long text pasted into Chat usually counts as one file. Approximate (typical error <2%) in date-range mode. Null on aggregated rows where a distinct count cannot be computed.

      - `distinct_projects_created_count: number`

        Same measure as `chat_metrics.distinct_projects_created_count`, for activity recorded while members had Chat and Cowork unified turned on. Exact in date-range mode: a creation belongs to exactly one day, so the per-day counts never overlap and their sum over the window is the exact count of distinct creations in it.

      - `distinct_projects_used_count: number or null`

        Same measure as `chat_metrics.distinct_projects_used_count`, for activity recorded while members had Chat and Cowork unified turned on. Approximate (typical error <2%) in date-range mode. Null on aggregated rows where a distinct count cannot be computed.

      - `distinct_shared_artifacts_viewed_count: number or null`

        Always null: shared-artifact views are not currently measured.

      - `distinct_skills_used_count: number or null`

        Same measure as `chat_metrics.distinct_skills_used_count`, for activity recorded while members had Chat and Cowork unified turned on. Approximate (typical error <2%) in date-range mode. Null on aggregated rows where a distinct count cannot be computed.

      - `message_count: number`

        Number of chat messages sent while members had Chat and Cowork unified
        turned on. A chat can start counting as a Cowork session, for example when
        Claude runs code or edits a file in it. Later messages in that chat can then
        count in `sessions.message_count` instead of here, so this count is not
        directly comparable with `chat_metrics.message_count`.

      - `shared_conversations_viewed_count: number`

        Same measure as `chat_metrics.shared_conversations_viewed_count`, for activity recorded while members had Chat and Cowork unified turned on.

      - `thinking_message_count: number`

        Number of chat messages that used extended thinking while members had
        Chat and Cowork unified turned on. It leaves out messages that count in
        `sessions.message_count`, and `sessions` has no thinking count.

    - `sessions: BetaAnalyticsChatCoworkUnifiedSessionsMetrics`

      Cowork session activity recorded while members had Chat and Cowork
      unified turned on.

      - `action_count: number`

        Same measure as `cowork_metrics.action_count`, for activity recorded while members had Chat and Cowork unified turned on.

      - `artifacts_created_count: number`

        Same measure as `cowork_metrics.artifacts_created_count`, for activity recorded while members had Chat and Cowork unified turned on. Exact in date-range mode: a creation belongs to exactly one day, so the per-day counts never overlap and their sum over the window is the exact count of distinct creations in it.

      - `connectors_used_count: number`

        Same measure as `cowork_metrics.connectors_used_count`, for activity recorded while members had Chat and Cowork unified turned on.

      - `dispatch_turn_count: number`

        Same measure as `cowork_metrics.dispatch_turn_count`, for activity recorded while members had Chat and Cowork unified turned on.

      - `distinct_connectors_used_count: number or null`

        Same measure as `cowork_metrics.distinct_connectors_used_count`, for activity recorded while members had Chat and Cowork unified turned on. Approximate (typical error <2%) in date-range mode. Null on aggregated rows where a distinct count cannot be computed.

      - `distinct_plugins_used_count: number or null`

        Same measure as `cowork_metrics.distinct_plugins_used_count`, for activity recorded while members had Chat and Cowork unified turned on. Approximate (typical error <2%) in date-range mode. Null on aggregated rows where a distinct count cannot be computed.

      - `distinct_session_count: number or null`

        Same measure as `cowork_metrics.distinct_session_count`, for activity recorded while members had Chat and Cowork unified turned on. Approximate (typical error <2%) in date-range mode. Null on aggregated rows where a distinct count cannot be computed.

      - `distinct_skills_used_count: number or null`

        Same measure as `cowork_metrics.distinct_skills_used_count`, for activity recorded while members had Chat and Cowork unified turned on. Approximate (typical error <2%) in date-range mode. Null on aggregated rows where a distinct count cannot be computed.

      - `edit_tool_count: number or null`

        Same measure as `cowork_metrics.edit_tool_count`, for activity recorded while members had Chat and Cowork unified turned on.

      - `file_edit_count: number or null`

        Same measure as `cowork_metrics.file_edit_count`, for activity recorded while members had Chat and Cowork unified turned on.

      - `message_count: number`

        Same measure as `cowork_metrics.message_count`, for activity recorded while members had Chat and Cowork unified turned on.

      - `multi_edit_tool_count: number or null`

        Same measure as `cowork_metrics.multi_edit_tool_count`, for activity recorded while members had Chat and Cowork unified turned on. Claude no longer has a multi-edit tool, so expect 0 when not null; each edit is now a separate Edit tool call, counted in `edit_tool_count` and `file_edit_count`.

      - `notebook_edit_tool_count: number or null`

        Same measure as `cowork_metrics.notebook_edit_tool_count`, for activity recorded while members had Chat and Cowork unified turned on.

      - `plugins_used_count: number or null`

        Same measure as `cowork_metrics.plugins_used_count`, for activity recorded while members had Chat and Cowork unified turned on.

      - `sessions_with_file_edits_count: number or null`

        Same measure as `cowork_metrics.sessions_with_file_edits_count`, for activity recorded while members had Chat and Cowork unified turned on. Approximate (typical error <2%) in date-range mode. Null on aggregated rows where a distinct count cannot be computed.

      - `skills_used_count: number`

        Same measure as `cowork_metrics.skills_used_count`, for activity recorded while members had Chat and Cowork unified turned on.

      - `write_tool_count: number or null`

        Same measure as `cowork_metrics.write_tool_count`, for activity recorded while members had Chat and Cowork unified turned on.

  - `claude_tag_metrics: optional BetaAnalyticsClaudeTagMetrics or null`

    Claude Tag activity in Slack by a user who has linked a Claude account. Activity by Slack users who have not linked an account appears only in the `/summaries` Claude Tag counts, so these rows do not add up to those counts. Omitted from the response on deployments that do not offer Claude Tag reporting.

    - `active_day_count: number or null`

      1 on a day the user was active in Claude Tag in Slack, otherwise 0. Summed over the window in date-range mode, so it is the number of active days; on grouped rows, the total of each member's active days. Null when Claude Tag data cannot be read for the request. Otherwise, 0 on a row filtered by project, and null on any other row when no covered day was measured.

    - `active_message_count: number or null`

      Number of the user's Slack messages that made them active: @-mentions, direct messages, group direct message asks, and thread posts Claude answered. Other messages are not counted. Null when Claude Tag data cannot be read for the request. Otherwise, 0 on a row filtered by project, and null on any other row when no covered day was measured.

  - `last_activity_date: optional string or null`

    Most recent UTC day (YYYY-MM-DD) within the requested window on which the user had any counted activity. In single-day mode, it equals the requested `date`. In date-range rollup mode, it is the latest active day from `starting_date` (inclusive) to `ending_date` (exclusive), never a day earlier than the window start.

    On filtered requests (`filter[]`), only days matching the filter count: with `filter[]=rbac_group_id:{id}`, it is the last day the user was active while a member of that group, consistent with the row's other metrics. On grouped (`group_by[]`) rows, it is the latest day any member of the group was active (the requested `date` in single-day mode). Omitted from the response while last-activity reporting is not enabled for this organization.

    format: date

  - `rbac_group_id: optional string or null`

    Tagged RBAC group identifier (`rbac_group_...`), matching the spend-limits API spelling. Present only when the request grouped by `rbac_group_id`.

  - `rbac_group_name: optional string or null`

    Resolved RBAC group display name, alongside `rbac_group_id` when name resolution is available. Null if the group has been deleted or its name could not be resolved; `rbac_group_id` remains the stable key.

- `next_page: string or null`

  Opaque cursor for the next page, or null if there are no more results.
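
The window rule for `last_activity_date` in date-range mode (inclusive start, exclusive end) can be sketched locally. The helper below is hypothetical and is not how the service computes the field; the dates are illustrative.

```bash
# Hypothetical helper: latest_active_day START END [DAY...]
# Prints the latest DAY with START <= DAY < END.
latest_active_day() {
  local start="$1" end="$2" last
  shift 2
  # YYYY-MM-DD strings sort chronologically, so string comparison suffices.
  last=$(printf '%s\n' "$@" |
    awk -v s="$start" -v e="$end" '$0 >= s && $0 < e' |
    sort | tail -n 1)
  echo "$last"
}

# 2026-02-28 precedes the window and 2026-03-08 is the exclusive end.
latest_active_day 2026-03-01 2026-03-08 \
  2026-02-28 2026-03-03 2026-03-07 2026-03-08  # prints 2026-03-07
```

For a filtered request, pass only the days that match the filter, such as the days on which the user held the RBAC group.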

## Example

```bash
curl https://api.anthropic.com/v1/organizations/analytics/users \
    -H 'anthropic-version: 2026-10-21' \
    -H "Authorization: Bearer $ANTHROPIC_API_KEY"
```
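
The request above returns a single page. A minimal sketch of fetching every page of a date range for one RBAC group follows. The `list_user_activity` helper is hypothetical; it sends each response's `next_page` cursor back in the `page` parameter.

```bash
# Hypothetical helper: list_user_activity START END GROUP_ID
# Prints each page's response body until next_page is null.
list_user_activity() {
  local start="$1" end="$2" group="$3" cursor="" body
  while :; do
    # -G sends the --data-urlencode pairs as a GET query string.
    # The cursor goes in the "page" parameter; it is omitted on the first request.
    body=$(curl --silent --show-error --fail -G \
      https://api.anthropic.com/v1/organizations/analytics/users \
      -H 'anthropic-version: 2026-10-21' \
      -H "Authorization: Bearer $ANTHROPIC_API_KEY" \
      --data-urlencode "starting_date=$start" \
      --data-urlencode "ending_date=$end" \
      --data-urlencode "filter[]=rbac_group_id:$group" \
      ${cursor:+--data-urlencode "page=$cursor"}) || return 1
    printf '%s\n' "$body"
    # Matches only a quoted string, so "next_page": null leaves cursor empty.
    cursor=$(printf '%s\n' "$body" |
      sed -n 's/.*"next_page": *"\([^"]*\)".*/\1/p')
    [ -n "$cursor" ] || break
  done
}

# Usage, with a hypothetical GROUP_ID variable holding a tagged id or group UUID:
# list_user_activity 2026-03-01 2026-03-08 "$GROUP_ID"
```

The `sed` extraction keeps the sketch free of extra dependencies and assumes the cursor contains no escaped characters; a JSON parser such as `jq` is more robust.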

### Response (200)

```json
{
  "data": [
    {
      "chat_metrics": {
        "connectors_used_count": 0,
        "distinct_artifacts_created_count": 0,
        "distinct_connectors_used_count": 0,
        "distinct_conversation_count": 0,
        "distinct_files_uploaded_count": 0,
        "distinct_projects_created_count": 0,
        "distinct_projects_used_count": 0,
        "distinct_shared_artifacts_viewed_count": 0,
        "distinct_skills_used_count": 0,
        "message_count": 0,
        "shared_conversations_viewed_count": 0,
        "thinking_message_count": 0
      },
      "claude_apps_tagged_request_count": 0,
      "claude_code_metrics": {
        "core_metrics": {
          "artifacts_created_count": 0,
          "commit_count": 0,
          "distinct_session_count": 0,
          "lines_of_code": {
            "added_count": 0,
            "removed_count": 0
          },
          "pull_request_count": 0
        },
        "tool_actions": {
          "edit_tool": {
            "accepted_count": 0,
            "rejected_count": 0
          },
          "multi_edit_tool": {
            "accepted_count": 0,
            "rejected_count": 0
          },
          "notebook_edit_tool": {
            "accepted_count": 0,
            "rejected_count": 0
          },
          "write_tool": {
            "accepted_count": 0,
            "rejected_count": 0
          }
        }
      },
      "connector_file_download_count": 0,
      "connector_file_upload_count": 0,
      "cowork_metrics": {
        "action_count": 0,
        "artifacts_created_count": 0,
        "connectors_used_count": 0,
        "dispatch_turn_count": 0,
        "distinct_connectors_used_count": 0,
        "distinct_plugins_used_count": 0,
        "distinct_session_count": 0,
        "distinct_skills_used_count": 0,
        "edit_tool_count": 0,
        "file_edit_count": 0,
        "message_count": 0,
        "multi_edit_tool_count": 0,
        "notebook_edit_tool_count": 0,
        "plugins_used_count": 0,
        "sessions_with_file_edits_count": 0,
        "skills_used_count": 0,
        "write_tool_count": 0
      },
      "design_metrics": {
        "distinct_projects_created_count": 0,
        "distinct_projects_used_count": 0,
        "distinct_session_count": 0,
        "message_count": 0
      },
      "distinct_user_count": 0,
      "office_metrics": {
        "excel": {
          "connectors_used_count": 0,
          "distinct_connectors_used_count": 0,
          "distinct_session_count": 0,
          "distinct_skills_used_count": 0,
          "message_count": 0,
          "skills_used_count": 0
        },
        "outlook": {
          "connectors_used_count": 0,
          "distinct_connectors_used_count": 0,
          "distinct_session_count": 0,
          "distinct_skills_used_count": 0,
          "message_count": 0,
          "skills_used_count": 0
        },
        "powerpoint": {
          "connectors_used_count": 0,
          "distinct_connectors_used_count": 0,
          "distinct_session_count": 0,
          "distinct_skills_used_count": 0,
          "message_count": 0,
          "skills_used_count": 0
        },
        "word": {
          "connectors_used_count": 0,
          "distinct_connectors_used_count": 0,
          "distinct_session_count": 0,
          "distinct_skills_used_count": 0,
          "message_count": 0,
          "skills_used_count": 0
        }
      },
      "science_metrics": {
        "delegation_count": 0,
        "distinct_session_count": 0,
        "message_count": 0,
        "remote_compute_job_count": 0,
        "skills_used_count": 0
      },
      "user": {
        "id": "id",
        "email_address": "email_address",
        "type": "user"
      },
      "web_search_count": 0,
      "chat_cowork_unified_metrics": {
        "chat": {
          "connectors_used_count": 0,
          "distinct_artifacts_created_count": 0,
          "distinct_connectors_used_count": 0,
          "distinct_conversation_count": 0,
          "distinct_files_uploaded_count": 0,
          "distinct_projects_created_count": 0,
          "distinct_projects_used_count": 0,
          "distinct_shared_artifacts_viewed_count": 0,
          "distinct_skills_used_count": 0,
          "message_count": 0,
          "shared_conversations_viewed_count": 0,
          "thinking_message_count": 0
        },
        "sessions": {
          "action_count": 0,
          "artifacts_created_count": 0,
          "connectors_used_count": 0,
          "dispatch_turn_count": 0,
          "distinct_connectors_used_count": 0,
          "distinct_plugins_used_count": 0,
          "distinct_session_count": 0,
          "distinct_skills_used_count": 0,
          "edit_tool_count": 0,
          "file_edit_count": 0,
          "message_count": 0,
          "multi_edit_tool_count": 0,
          "notebook_edit_tool_count": 0,
          "plugins_used_count": 0,
          "sessions_with_file_edits_count": 0,
          "skills_used_count": 0,
          "write_tool_count": 0
        }
      },
      "claude_tag_metrics": {
        "active_day_count": 0,
        "active_message_count": 0
      },
      "last_activity_date": "2019-12-27",
      "rbac_group_id": "rbac_group_id",
      "rbac_group_name": "rbac_group_name"
    }
  ],
  "next_page": "next_page"
}
```
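
The sample shows `0` for both `claude_tag_metrics` counts, but either can be null. The sketch below restates the documented precedence between null and `0`. The helper and its arguments are hypothetical.

```bash
# Hypothetical helper:
#   tag_metric READABLE PROJECT_FILTERED MEASURED_DAYS TOTAL
# READABLE and PROJECT_FILTERED are "yes" or "no".
tag_metric() {
  local readable="$1" project="$2" measured="$3" total="$4"
  if [ "$readable" != yes ]; then
    echo null      # Claude Tag data cannot be read for the request
  elif [ "$project" = yes ]; then
    echo 0         # 0 on a row filtered by project
  elif [ "$measured" -eq 0 ]; then
    echo null      # no covered day was measured
  else
    echo "$total"  # the count summed over the window
  fi
}

tag_metric no yes 7 4   # prints null
tag_metric yes yes 7 4  # prints 0
tag_metric yes no 0 0   # prints null
tag_metric yes no 7 4   # prints 4
```

When aggregating rows, treat null as unknown rather than as zero, since it means the data was unavailable, not that the user was inactive.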