---
title: List Users
url: https://platform.claude.com/docs/en/api/beta/organization/users/list
---

# List Users

**GET** `/v1/organizations/users`

List the organization's members.

## Query parameters

- `after_id: optional string`

  ID of the object to use as a pagination cursor. When provided, the response contains the page of results immediately after this object.

- `before_id: optional string`

  ID of the object to use as a pagination cursor. When provided, the response contains the page of results immediately before this object.

- `email: optional string`

  Filter by user email.

  format: email

- `limit: optional number`

  Number of items to return per page.

  Defaults to `20`. Ranges from `1` to `1000`.

  default: 20, minimum: 1, maximum: 1000

- `"roles[]": optional array of string`

  Return only users whose `role` equals one of the supplied values. Repeat the parameter to supply several values; a user is included if their role matches any of them (logical OR).

  Accepted values depend on the organization type: Console and API organizations accept `user`, `developer`, `billing`, `admin`, and `claude_code_user`; Claude Enterprise organizations accept `user`, `owner`, `primary_owner`, `membership_admin`, and `managed`.
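
A minimal sketch of how the filter parameters above can be sent with `curl`. The function names `list_users_by_role` and `find_user_by_email` are hypothetical, the URL and headers are the ones this page uses for the endpoint, and the sketch assumes the server decodes the percent-encoded name `roles%5B%5D` as `roles[]`.

```bash
# Hypothetical helper. Usage: list_users_by_role LIMIT ROLE [ROLE...]
list_users_by_role() {
  local limit="$1"
  shift

  # Reject anything outside the documented range of 1 to 1000.
  if ! [ "$limit" -ge 1 ] || ! [ "$limit" -le 1000 ]; then
    echo "limit must be between 1 and 1000" >&2
    return 1
  fi

  # Repeat the parameter once per role; the server ORs the values.
  # Assumption: %5B%5D is decoded as []. The documented role names contain
  # only letters and underscores, so the values are appended unencoded.
  local query="limit=$limit"
  local role
  for role in "$@"; do
    query="$query&roles%5B%5D=$role"
  done

  curl --silent --show-error \
      "https://api.anthropic.com/v1/organizations/users?$query" \
      -H 'anthropic-version: 2026-10-21' \
      -H "Authorization: Bearer $ANTHROPIC_API_KEY"
}

# Hypothetical helper. Usage: find_user_by_email EMAIL
find_user_by_email() {
  # --get moves the data into the query string; --data-urlencode escapes
  # the value, including characters such as + and @.
  curl --silent --show-error --get \
      https://api.anthropic.com/v1/organizations/users \
      --data-urlencode "email=$1" \
      -H 'anthropic-version: 2026-10-21' \
      -H "Authorization: Bearer $ANTHROPIC_API_KEY"
}
```

For example, `list_users_by_role 100 admin developer` requests up to 100 members who are either admins or developers, which are role values accepted by Console and API organizations.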

## Headers

- `"anthropic-version": optional string`

  The version of the Claude API you want to use.

  Read more about [versioning and our version history](https://platform.claude.com/docs/en/api/versioning?sdk=http).

## Returns

- `data: array of BetaOrganizationUser`

  - `type: "user"`

    Object type.

    For Users, this is always `"user"`.

    default: user

  - `id: string`

    ID of the User.

  - `added_at: string`

    RFC 3339 datetime string indicating when the User joined the Organization.

    format: date-time

  - `email: string`

    Email of the User.

  - `name: string`

    Name of the User.

  - `role: BetaOrganizationRole`

    Organization role of the User.

    - `"admin"`

    - `"billing"`

    - `"claude_code_user"`

    - `"developer"`

    - `"managed"`

    - `"membership_admin"`

    - `"owner"`

    - `"primary_owner"`

    - `"user"`

- `first_id: string or null`

  First ID in the `data` list. Can be used as the `before_id` for the previous page.

- `has_more: boolean`

  Indicates whether more results exist in the requested page direction.

- `last_id: string or null`

  Last ID in the `data` list. Can be used as the `after_id` for the next page.
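
The `has_more` and `last_id` fields above are enough to walk forward through every page. A minimal sketch, assuming user IDs are safe to place in a URL without encoding and that each JSON key appears on the same line as its value. The function name `list_all_user_pages` is hypothetical, and `grep` and `cut` stand in for a JSON parser to keep the example free of dependencies.

```bash
# Hypothetical helper: print the raw JSON body of every page, in order.
list_all_user_pages() {
  local url='https://api.anthropic.com/v1/organizations/users?limit=1000'
  local cursor=''
  local page

  while :; do
    # Append after_id only once a cursor exists (every page after the first).
    # Assumption: IDs need no URL encoding.
    page=$(curl --silent --show-error --fail \
        "$url${cursor:+&after_id=$cursor}" \
        -H 'anthropic-version: 2026-10-21' \
        -H "Authorization: Bearer $ANTHROPIC_API_KEY") || return 1
    printf '%s\n' "$page"

    # Stop unless the response reports more results.
    # Assumption: each key and its value are on the same line.
    printf '%s\n' "$page" |
      grep -Eq '"has_more"[[:space:]]*:[[:space:]]*true' || break

    # Use last_id as the next cursor; it comes out empty when last_id is null.
    cursor=$(printf '%s\n' "$page" |
      grep -Eo '"last_id"[[:space:]]*:[[:space:]]*"[^"]*"' |
      cut -d '"' -f 4)
    [ -n "$cursor" ] || break
  done
}
```

Setting `limit` to its maximum of `1000` keeps the number of requests low. To page backward from a known ID, the same loop would read `first_id` and send it as `before_id`.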

## Example

```bash
curl https://api.anthropic.com/v1/organizations/users \
    -H 'anthropic-version: 2026-10-21' \
    -H "Authorization: Bearer $ANTHROPIC_API_KEY"
```

### Response (200)

```json
{
  "data": [
    {
      "id": "user_01WxYzAbCdEfGhJkMnPqRsTu",
      "added_at": "2024-10-30T23:58:27.427722Z",
      "email": "user@example.com",
      "name": "Jane Doe",
      "role": "admin",
      "type": "user"
    }
  ],
  "first_id": "first_id",
  "has_more": true,
  "last_id": "last_id"
}
```