---
title: List Vaults
url: https://platform.claude.com/docs/en/api/beta/vaults/list
---

# List Vaults

**GET** `/v1/vaults`

Returns a paginated list of vaults, newest first.

## Query parameters

- `include_archived: optional boolean`

  Whether to include archived vaults in the results. Defaults to `false`.

- `limit: optional number`

  Maximum number of vaults to return per page. Defaults to `20`; the maximum is `100`.

  format: int32, maximum: 100

- `page: optional string`

  To get the next page, pass the `next_page` value from a previous [List Vaults](https://platform.claude.com/docs/en/api/beta/vaults/list?sdk=http) response. Omit it to get the first page.
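
The three query parameters can be combined in a single request. The following is a minimal sketch, assuming the same URL and headers as the `curl` example on this page; the `list_vaults` function and its argument order are hypothetical, not part of any SDK or CLI.

```bash
# Hypothetical helper. Usage: list_vaults [include_archived] [limit] [page]
list_vaults() {
  local include_archived="${1:-false}"  # documented default
  local limit="${2:-20}"                # documented default
  local page="${3:-}"                   # empty means "first page"

  # Reject values above the documented maximum before sending the request.
  if [ "$limit" -gt 100 ]; then
    echo "limit must be at most 100" >&2
    return 1
  fi

  # Reuse the positional parameters as the list of curl query arguments.
  set -- --data-urlencode "include_archived=$include_archived" \
         --data-urlencode "limit=$limit"

  # Send page only when a token was given.
  if [ -n "$page" ]; then
    set -- "$@" --data-urlencode "page=$page"
  fi

  # -G makes curl append the data to the URL as a query string on a GET request.
  curl -sS -G https://api.anthropic.com/v1/vaults "$@" \
      -H 'anthropic-version: 2026-10-21' \
      -H 'anthropic-beta: managed-agents-2026-04-01' \
      -H "Authorization: Bearer $ANTHROPIC_API_KEY"
}
```

For example, `list_vaults true 50` requests the first 50 vaults, including archived ones. `--data-urlencode` is used because page tokens can contain characters such as `=` that should be percent-encoded in a query string.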

## Headers

- `"anthropic-version": optional string`

  The version of the Claude API you want to use.

  Read more about [versioning and our version history](https://platform.claude.com/docs/en/api/versioning?sdk=http).

- `"anthropic-beta": optional array of AnthropicBeta`

  This endpoint is in beta, so requests must include `managed-agents-2026-04-01` in this header.

  - `string`

  - `"computer-use-2024-10-22"`

  - `"computer-use-2025-01-24"`

  - `"output-128k-2025-02-19"`

  - `"mcp-client-2025-04-04"`

  - `"mcp-client-2025-11-20"`

  - `"dev-full-thinking-2025-05-14"`

  - `"interleaved-thinking-2025-05-14"`

  - `"code-execution-2025-05-22"`

  - `"context-1m-2025-08-07"`

  - `"context-management-2025-06-27"`

  - `"model-context-window-exceeded-2025-08-26"`

  - `"fast-mode-2026-02-01"`

  - `"output-300k-2026-03-24"`

  - `"user-profiles-2026-03-24"`

  - `"user-profiles-2026-08-18"`

  - `"user-profiles-2026-09-04"`

  - `"advisor-tool-2026-03-01"`

  - `"managed-agents-2026-04-01"`

  - `"dreaming-2026-04-21"`

  - `"thinking-token-count-2026-05-13"`

  - `"server-side-fallback-2026-06-01"`

  - `"server-side-fallback-2026-07-01"`

  - `"fallback-credit-2026-06-01"`

  - `"fallback-credit-2026-07-01"`

  - `"agent-memory-2026-07-22"`

  - `"mid-conversation-tool-changes-2026-07-01"`

  - `"compact-2026-01-12"`

  - `"computer-use-2025-11-24"`

  - `"mcp-tunnels-2026-06-22"`

  - `"structured-outputs-2025-11-13"`

  - `"task-budgets-2026-03-13"`

  - `"thinking-display-updates-2026-08-18"`

  - `"mid-conversation-output-config-2026-07-01"`

  - `"thinking-binding-controls-2026-08-01"`

  - `"mid-conversation-system-clear-at-2026-08-21"`

  - `"compact-2026-09-04"`

  - `"inline-tools-2026-09-15"`

  - `"mcp-client-2026-09-15"`

  - `"ce-plugins-2026-09-01"`

  - `"spend-limit-reads-2026-09-26"`

  - `"telemetry-destinations-2026-08-11"`

  - `"webhooks-2026-10-07"`

  - `"admin-user-sign-out-2026-10-08"`

  - `"message-threads-2026-08-12"`

  - `"analytics-usage-cost-2026-08-24"`

  - `"experimental-claude-tag-2026-10-21"`

  - `"admin-ip-allowlist-2026-10-22"`

  - `"ce-claude-code-managed-settings-2026-10-06"`

  - `"ce-connectors-2026-09-16"`

  - `"ce-project-tags-2026-10-09"`

  - `"efs-2026-10-01"`

  - `"google-managed-data-controls-2026-09-01"`

  - `"mcp-client-2026-11-21"`

  - `"platform-efs-attestation-2026-11-05"`

  - `"resumption-2026-10-08"`

  - `"thinking-display-titles-2026-12-01"`

  - `"user-profiles-billing-2026-10-01"`

- `"anthropic-workspace-id": optional string`

  Optional header to select the Workspace for this request. The value is a Workspace ID (for example, `wrkspc_011CZkZaBF1tNoB5wlCeusgy`).

  Only needed for credentials that can act on more than one Workspace. A credential that belongs to a specific Workspace may omit it; if sent, it must match that Workspace.
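
The header rules above can be sketched as a small wrapper that always sends the required beta and adds the Workspace header only when one is configured. The `list_vaults_with_headers` function and the `ANTHROPIC_WORKSPACE_ID` variable are hypothetical names, and the sketch assumes that multiple `anthropic-beta` values are sent comma-separated in one header.

```bash
# Hypothetical helper. Usage: list_vaults_with_headers [extra_beta ...]
list_vaults_with_headers() {
  local betas='managed-agents-2026-04-01'  # required by this endpoint
  local beta

  # Assumption: additional beta names are joined with commas in a single header.
  for beta in "$@"; do
    betas="$betas,$beta"
  done

  # Reuse the positional parameters as the list of curl header arguments.
  set -- -H "anthropic-beta: $betas"

  # ANTHROPIC_WORKSPACE_ID is a hypothetical variable; leave it unset for a
  # credential that belongs to a single Workspace.
  if [ -n "${ANTHROPIC_WORKSPACE_ID:-}" ]; then
    set -- "$@" -H "anthropic-workspace-id: $ANTHROPIC_WORKSPACE_ID"
  fi

  curl -sS https://api.anthropic.com/v1/vaults "$@" \
      -H 'anthropic-version: 2026-10-21' \
      -H "Authorization: Bearer $ANTHROPIC_API_KEY"
}
```

Omitting the Workspace header when the variable is empty avoids sending a value that does not match the credential's Workspace.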

## Returns

- `data: optional array of BetaManagedAgentsVault`

  The vaults on this page, newest first.

  - `type: "vault"`

  - `id: string`

    The unique ID of the vault (`vlt_...`).

  - `archived_at: string or null`

    When the vault was archived, or `null` if it is not archived.

    format: date-time

  - `created_at: string`

    When the vault was created, as an RFC 3339 timestamp.

    format: date-time

  - `display_name: string`

    Human-readable name for the vault.

  - `metadata: map[string]`

    Arbitrary key-value metadata attached to the vault.

  - `updated_at: string`

    When the vault was last updated, as an RFC 3339 timestamp.

    format: date-time

- `next_page: optional string or null`

  Pagination token for the next page, or `null` if there are no more results. Pass it as the `page` query parameter.
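
To retrieve every vault, feed each response's `next_page` back in as `page` until it is `null`. The loop below is a minimal sketch: `list_all_vaults` is a hypothetical name, and the `sed` extraction assumes that no `metadata` key is also called `next_page`.

```bash
# Hypothetical helper: prints the raw JSON body of every page, in order.
list_all_vaults() {
  local page='' body

  while :; do
    # Request the largest documented page size to reduce round trips.
    set -- --data-urlencode 'limit=100'
    if [ -n "$page" ]; then
      set -- "$@" --data-urlencode "page=$page"
    fi

    # -f makes curl exit non-zero on HTTP errors, which stops the loop.
    body=$(curl -fsS -G https://api.anthropic.com/v1/vaults "$@" \
        -H 'anthropic-version: 2026-10-21' \
        -H 'anthropic-beta: managed-agents-2026-04-01' \
        -H "Authorization: Bearer $ANTHROPIC_API_KEY") || return 1
    printf '%s\n' "$body"

    # Matches only a string value, so a null or missing next_page yields "".
    # Assumption: no metadata key is named next_page.
    page=$(printf '%s\n' "$body" |
        sed -n 's/.*"next_page"[[:space:]]*:[[:space:]]*"\([^"]*\)".*/\1/p')
    [ -n "$page" ] || break
  done
}
```

The token is passed back unchanged rather than decoded or constructed. A real JSON parser is more robust than `sed` for reading `next_page` and removes the assumption about `metadata` keys.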

## Example

```bash
curl https://api.anthropic.com/v1/vaults \
    -H 'anthropic-version: 2026-10-21' \
    -H 'anthropic-beta: managed-agents-2026-04-01' \
    -H "Authorization: Bearer $ANTHROPIC_API_KEY"
```

### Response (200)

```json
{
  "data": [
    {
      "id": "vlt_011CZkZDLs7fYzm1hXNPeRjv",
      "archived_at": null,
      "created_at": "2026-03-15T10:00:00Z",
      "display_name": "Example vault",
      "metadata": {
        "environment": "production"
      },
      "type": "vault",
      "updated_at": "2026-03-15T10:00:00Z"
    }
  ],
  "next_page": "page_MjAyNS0wNS0xNFQwMDowMDowMFo="
}
```

## Example (Claude Platform on AWS)

```bash
curl "https://aws-external-anthropic.$AWS_REGION.api.aws/v1/vaults" \
    -H 'anthropic-version: 2026-10-21' \
    -H 'anthropic-beta: managed-agents-2026-04-01' \
    --aws-sigv4 "aws:amz:$AWS_REGION:aws-external-anthropic" \
    --user "$AWS_ACCESS_KEY_ID:$AWS_SECRET_ACCESS_KEY" \
    -H "x-amz-security-token: $AWS_SESSION_TOKEN" \
    -H "anthropic-workspace-id: $ANTHROPIC_AWS_WORKSPACE_ID"
```

## Example (Google Cloud, Anthropic managed)

```bash
curl "https://claude.googleapis.com/v1/projects/$ANTHROPIC_GOOGLE_CLOUD_PROJECT/locations/global/workspaces/$ANTHROPIC_GOOGLE_CLOUD_WORKSPACE_ID/invoke/v1/vaults" \
    -H 'anthropic-version: 2026-10-21' \
    -H 'anthropic-beta: managed-agents-2026-04-01' \
    -H "Authorization: Bearer $(gcloud auth application-default print-access-token)"
```