---
title: List Work Items
url: https://platform.claude.com/docs/en/api/beta/environments/work/list
---

# List Work Items

**GET** `/v1/environments/{environment_id}/work`

List work items in an environment.

Authenticate by sending the environment key as a bearer token; this endpoint rejects Claude API keys. On [Claude Platform on AWS](https://platform.claude.com/docs/en/build-with-claude/claude-platform-on-aws?sdk=http) or [Claude Models on Google Cloud (Anthropic managed)](https://platform.claude.com/docs/en/build-with-claude/claude-models-on-google-cloud/anthropic-managed?sdk=http), use that platform's credentials instead.
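
Because a Claude API key is rejected, a script can catch the mix-up before it sends a request. This is a minimal sketch for the direct `api.anthropic.com` endpoint; the `work_auth_header` helper and the `ENVIRONMENT_KEY` variable are hypothetical names, and it assumes any Claude API key is stored in `ANTHROPIC_API_KEY`.

```bash
# Hypothetical helper: prints the Authorization header for this endpoint.
# Assumption: ENVIRONMENT_KEY holds the environment key and
# ANTHROPIC_API_KEY (if set) holds a Claude API key.
work_auth_header() {
  if [ -z "${ENVIRONMENT_KEY:-}" ]; then
    echo 'ENVIRONMENT_KEY is not set' >&2
    return 1
  fi
  # Catch the case where the Claude API key was copied in by mistake.
  if [ "$ENVIRONMENT_KEY" = "${ANTHROPIC_API_KEY:-}" ]; then
    echo 'ENVIRONMENT_KEY matches ANTHROPIC_API_KEY; use the environment key' >&2
    return 1
  fi
  printf 'Authorization: Bearer %s\n' "$ENVIRONMENT_KEY"
}
```

Use it as `auth=$(work_auth_header) && curl -H "$auth" ...` so the request is skipped when the check fails.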

## Path parameters

- `environment_id: string`

  Identifier of the environment whose work items are listed (e.g., `env_...`)

## Query parameters

- `limit: optional number`

  Maximum number of work items to return

  default: 20, minimum: 1, maximum: 1000

- `page: optional string`

  Opaque pagination cursor: the `next_page` value from the previous response
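
The following sketch shows one way to send both query parameters. It checks `limit` against the documented range and URL-encodes `page`, since an opaque cursor should be passed through without assuming anything about its characters. The `list_work_page` function and the `ENVIRONMENT_KEY` variable (holding the environment key) are hypothetical names.

```bash
# Hypothetical helper. Usage: list_work_page [limit] [page]
# Assumption: ENVIRONMENT_KEY holds the environment key.
list_work_page() {
  local limit="${1:-20}" page="${2:-}"

  # Non-numeric values also fail these tests and are rejected.
  if ! { [ "$limit" -ge 1 ] && [ "$limit" -le 1000 ]; } 2>/dev/null; then
    echo 'limit must be an integer from 1 to 1000' >&2
    return 2
  fi

  # Collect query arguments; omit page when requesting the first page.
  set -- --data-urlencode "limit=$limit"
  if [ -n "$page" ]; then
    set -- "$@" --data-urlencode "page=$page"
  fi

  # -G appends the encoded data to the URL and sends a GET request.
  curl -sS --fail -G \
      "https://api.anthropic.com/v1/environments/$ENVIRONMENT_ID/work" "$@" \
      -H 'anthropic-version: 2026-10-21' \
      -H 'anthropic-beta: managed-agents-2026-04-01' \
      -H "Authorization: Bearer $ENVIRONMENT_KEY"
}
```

For example, `list_work_page 50` requests the first 50 items, and `list_work_page 50 "$cursor"` requests the page identified by `$cursor`.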

## Headers

- `"anthropic-version": optional string`

  The version of the Claude API you want to use.

  See [versioning and version history](https://platform.claude.com/docs/en/api/versioning?sdk=http) for details.

- `"anthropic-beta": optional array of AnthropicBeta`

  One or more beta versions you want to use.

  - `string`

  - `"computer-use-2024-10-22"`

  - `"computer-use-2025-01-24"`

  - `"output-128k-2025-02-19"`

  - `"mcp-client-2025-04-04"`

  - `"mcp-client-2025-11-20"`

  - `"dev-full-thinking-2025-05-14"`

  - `"interleaved-thinking-2025-05-14"`

  - `"code-execution-2025-05-22"`

  - `"context-1m-2025-08-07"`

  - `"context-management-2025-06-27"`

  - `"model-context-window-exceeded-2025-08-26"`

  - `"fast-mode-2026-02-01"`

  - `"output-300k-2026-03-24"`

  - `"user-profiles-2026-03-24"`

  - `"user-profiles-2026-08-18"`

  - `"user-profiles-2026-09-04"`

  - `"advisor-tool-2026-03-01"`

  - `"managed-agents-2026-04-01"`

  - `"dreaming-2026-04-21"`

  - `"thinking-token-count-2026-05-13"`

  - `"server-side-fallback-2026-06-01"`

  - `"server-side-fallback-2026-07-01"`

  - `"fallback-credit-2026-06-01"`

  - `"fallback-credit-2026-07-01"`

  - `"agent-memory-2026-07-22"`

  - `"mid-conversation-tool-changes-2026-07-01"`

  - `"compact-2026-01-12"`

  - `"computer-use-2025-11-24"`

  - `"mcp-tunnels-2026-06-22"`

  - `"structured-outputs-2025-11-13"`

  - `"task-budgets-2026-03-13"`

  - `"thinking-display-updates-2026-08-18"`

  - `"mid-conversation-output-config-2026-07-01"`

  - `"thinking-binding-controls-2026-08-01"`

  - `"mid-conversation-system-clear-at-2026-08-21"`

  - `"compact-2026-09-04"`

  - `"inline-tools-2026-09-15"`

  - `"mcp-client-2026-09-15"`

  - `"ce-plugins-2026-09-01"`

  - `"spend-limit-reads-2026-09-26"`

  - `"telemetry-destinations-2026-08-11"`

  - `"webhooks-2026-10-07"`

  - `"admin-user-sign-out-2026-10-08"`

  - `"message-threads-2026-08-12"`

  - `"analytics-usage-cost-2026-08-24"`

  - `"experimental-claude-tag-2026-10-21"`

  - `"admin-ip-allowlist-2026-10-22"`

  - `"ce-claude-code-managed-settings-2026-10-06"`

  - `"ce-connectors-2026-09-16"`

  - `"ce-project-tags-2026-10-09"`

  - `"efs-2026-10-01"`

  - `"google-managed-data-controls-2026-09-01"`

  - `"mcp-client-2026-11-21"`

  - `"platform-efs-attestation-2026-11-05"`

  - `"resumption-2026-10-08"`

  - `"thinking-display-titles-2026-12-01"`

  - `"user-profiles-billing-2026-10-01"`
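
Since `anthropic-beta` is an array, a request can name more than one beta. This minimal sketch assumes multiple values are sent as a single comma-separated header; `beta_header` is a hypothetical helper name.

```bash
# Hypothetical helper: joins its arguments into one anthropic-beta header.
# Assumption: multiple beta names are sent comma-separated.
beta_header() {
  local IFS=,  # "$*" joins arguments with the first character of IFS
  printf 'anthropic-beta: %s\n' "$*"
}
```

Pass the result to curl, for example `-H "$(beta_header managed-agents-2026-04-01 agent-memory-2026-07-22)"`. The second name only illustrates the format; it is not implied to affect this endpoint.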

## Returns

- `BetaSelfHostedWorkListResponse object`

  A page of work items, with a cursor for fetching the next page.

  - `data: array of BetaSelfHostedWork`

    List of work items

    - `type: "work"`

      The type of object (always `work`)

      default: work

    - `id: string`

      Work identifier (e.g., `work_...`)

    - `acknowledged_at: string or null`

      RFC 3339 timestamp when the work item was acknowledged and assigned to a self-hosted sandbox

    - `created_at: string`

      RFC 3339 timestamp when the work item was created

    - `data: BetaSessionWorkData`

      The work to be performed

      - `type: "session"`

        Type of work data (always `session`)

      - `id: string`

        Session identifier (e.g., `session_...`)

    - `environment_id: string`

      Identifier of the environment this work item belongs to (e.g., `env_...`)

    - `latest_heartbeat_at: string or null`

      RFC 3339 timestamp of the most recent heartbeat

    - `metadata: map[string]`

      User-provided metadata key-value pairs associated with this work item

    - `secret: string or null`

      Credential payload used by the environment worker to execute this work item. May be populated when polling for work; null on all other retrieval paths.

    - `started_at: string or null`

      RFC 3339 timestamp when work execution started

    - `state: "queued" or "starting" or "active" or 2 more`

      Current state of the work item

      - `"queued"`

      - `"starting"`

      - `"active"`

      - `"stopping"`

      - `"stopped"`

    - `stop_requested_at: string or null`

      RFC 3339 timestamp when a stop was requested

    - `stopped_at: string or null`

      RFC 3339 timestamp when work execution stopped

  - `next_page: string or null`

    Opaque cursor for fetching the next page of results; pass it as the `page` query parameter
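
To list every work item, feed each response's `next_page` back in as `page`. This is a minimal sketch, assuming `jq` is installed and that a `null` `next_page` marks the last page; `list_all_work` and `ENVIRONMENT_KEY` (the environment key) are hypothetical names.

```bash
# Hypothetical helper: prints every work item as one JSON object per line.
# Assumptions: jq is installed, ENVIRONMENT_KEY holds the environment key,
# and a null next_page means there are no more pages.
list_all_work() {
  local page='' body
  while :; do
    set -- --data-urlencode 'limit=1000'
    if [ -n "$page" ]; then
      set -- "$@" --data-urlencode "page=$page"
    fi

    body=$(curl -sS --fail -G \
        "https://api.anthropic.com/v1/environments/$ENVIRONMENT_ID/work" "$@" \
        -H 'anthropic-version: 2026-10-21' \
        -H 'anthropic-beta: managed-agents-2026-04-01' \
        -H "Authorization: Bearer $ENVIRONMENT_KEY") || return 1

    printf '%s\n' "$body" | jq -c '.data[]' || return 1

    # "// empty" yields no output when next_page is null, ending the loop.
    page=$(printf '%s\n' "$body" | jq -r '.next_page // empty') || return 1
    [ -n "$page" ] || break
  done
}
```

Requesting the maximum `limit` of 1000 keeps the number of round trips low, and one object per line lets downstream tools process items as each page arrives.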

## Example

```bash
curl https://api.anthropic.com/v1/environments/$ENVIRONMENT_ID/work \
    -H 'anthropic-version: 2026-10-21' \
    -H 'anthropic-beta: managed-agents-2026-04-01' \
    -H "Authorization: Bearer $ANTHROPIC_API_KEY"
```

### Response (200)

```json
{
  "data": [
    {
      "id": "id",
      "acknowledged_at": "acknowledged_at",
      "created_at": "created_at",
      "data": {
        "id": "id",
        "type": "session"
      },
      "environment_id": "environment_id",
      "latest_heartbeat_at": "latest_heartbeat_at",
      "metadata": {
        "foo": "string"
      },
      "secret": "secret",
      "started_at": "started_at",
      "state": "queued",
      "stop_requested_at": "stop_requested_at",
      "stopped_at": "stopped_at",
      "type": "work"
    }
  ],
  "next_page": "next_page"
}
```
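
The `state` and timestamp fields can be filtered on the client side. The sketch below reads a response body of this shape on standard input, assuming `jq` is installed; `count_by_state` and `pending_stops` are hypothetical helper names.

```bash
# Hypothetical helpers; both read a response body on stdin and assume jq.

# Prints one tab-separated line per state present: state, item count.
count_by_state() {
  jq -r '.data | group_by(.state)[] | [.[0].state, length] | @tsv'
}

# Prints work id, session id, and state for items that have a stop request
# but no stopped_at timestamp yet.
pending_stops() {
  jq -r '.data[]
    | select(.stop_requested_at != null and .stopped_at == null)
    | [.id, .data.id, .state]
    | @tsv'
}
```

Pipe the curl output into either function. Each call covers only the page it receives, not the whole environment.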

## Example (Claude Platform on AWS)

```bash
curl "https://aws-external-anthropic.$AWS_REGION.api.aws/v1/environments/$ENVIRONMENT_ID/work" \
    -H 'anthropic-version: 2026-10-21' \
    -H 'anthropic-beta: managed-agents-2026-04-01' \
    --aws-sigv4 "aws:amz:$AWS_REGION:aws-external-anthropic" \
    --user "$AWS_ACCESS_KEY_ID:$AWS_SECRET_ACCESS_KEY" \
    -H "x-amz-security-token: $AWS_SESSION_TOKEN" \
    -H "anthropic-workspace-id: $ANTHROPIC_AWS_WORKSPACE_ID"
```
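
The `x-amz-security-token` header applies only to temporary AWS credentials, which come with a session token. This sketch wraps the same request and sends the header only when `AWS_SESSION_TOKEN` is set; `list_work_aws` is a hypothetical helper name, and it assumes curl 7.75.0 or later for `--aws-sigv4`.

```bash
# Hypothetical helper: extra arguments are forwarded to curl unchanged.
# Assumption: curl 7.75.0 or later (needed for --aws-sigv4).
list_work_aws() {
  # Long-term access keys have no session token, so skip the header for them.
  if [ -n "${AWS_SESSION_TOKEN:-}" ]; then
    set -- "$@" -H "x-amz-security-token: $AWS_SESSION_TOKEN"
  fi

  curl -sS --fail \
      "https://aws-external-anthropic.$AWS_REGION.api.aws/v1/environments/$ENVIRONMENT_ID/work" \
      -H 'anthropic-version: 2026-10-21' \
      -H 'anthropic-beta: managed-agents-2026-04-01' \
      --aws-sigv4 "aws:amz:$AWS_REGION:aws-external-anthropic" \
      --user "$AWS_ACCESS_KEY_ID:$AWS_SECRET_ACCESS_KEY" \
      -H "anthropic-workspace-id: $ANTHROPIC_AWS_WORKSPACE_ID" \
      "$@"
}
```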

## Example (Google Cloud, Anthropic managed)

```bash
curl "https://claude.googleapis.com/v1/projects/$ANTHROPIC_GOOGLE_CLOUD_PROJECT/locations/global/workspaces/$ANTHROPIC_GOOGLE_CLOUD_WORKSPACE_ID/invoke/v1/environments/$ENVIRONMENT_ID/work" \
    -H 'anthropic-version: 2026-10-21' \
    -H 'anthropic-beta: managed-agents-2026-04-01' \
    -H "Authorization: Bearer $(gcloud auth application-default print-access-token)"
```
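
With the token inlined, a failed `gcloud` call still sends the request, with an empty bearer token. This sketch fetches the token first, stops if that fails, and forwards extra curl arguments such as query parameters; `list_work_gcp` is a hypothetical helper name, and it assumes Application Default Credentials are already configured.

```bash
# Hypothetical helper: extra arguments are forwarded to curl unchanged.
# Assumption: Application Default Credentials are already configured.
list_work_gcp() {
  local token base
  # Fetch a token per call and stop if gcloud fails.
  token=$(gcloud auth application-default print-access-token) || return 1

  base="https://claude.googleapis.com/v1/projects/$ANTHROPIC_GOOGLE_CLOUD_PROJECT"
  base="$base/locations/global/workspaces/$ANTHROPIC_GOOGLE_CLOUD_WORKSPACE_ID/invoke"

  curl -sS --fail "$base/v1/environments/$ENVIRONMENT_ID/work" \
      -H 'anthropic-version: 2026-10-21' \
      -H 'anthropic-beta: managed-agents-2026-04-01' \
      -H "Authorization: Bearer $token" \
      "$@"
}
```

For example, `list_work_gcp -G --data-urlencode 'limit=100'` requests up to 100 items.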