---
title: List Workspace Members
url: https://platform.claude.com/docs/en/api/beta/organization/workspaces/members/list
---

# List Workspace Members

**GET** `/v1/organizations/workspaces/{workspace_id}/members`

Returns a paginated list of the members of a Workspace, including each member's role.

## Path parameters

- `workspace_id: string`

  ID of the Workspace.

## Query parameters

- `after_id: optional string`

  ID of the object to use as a cursor for pagination. When provided, returns the page of results immediately after this object.

- `before_id: optional string`

  ID of the object to use as a cursor for pagination. When provided, returns the page of results immediately before this object.

- `limit: optional number`

  Number of items to return per page.

  Defaults to `20`. Ranges from `1` to `1000`.

  default: 20, minimum: 1, maximum: 1000
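
The query parameters above can be combined into a request URL as in this minimal sketch. The helper name `members_url` and the cursor value `CURSOR_ID` are hypothetical. The sketch assumes that IDs need no URL encoding and that each request sends only one cursor parameter.

```bash
# Hypothetical helper: prints the request URL for one page of members.
# Usage: members_url WORKSPACE_ID LIMIT [after_id|before_id CURSOR]
members_url() {
  local workspace_id="$1" limit="$2" param="${3:-}" cursor="${4:-}"

  # Reject anything that is not a whole number.
  case "$limit" in
    ''|*[!0-9]*) echo "limit must be an integer" >&2; return 1 ;;
  esac

  # Enforce the documented range of 1 to 1000.
  if [ "$limit" -lt 1 ] || [ "$limit" -gt 1000 ]; then
    echo "limit must be between 1 and 1000" >&2
    return 1
  fi

  local url="https://api.anthropic.com/v1/organizations/workspaces/$workspace_id/members?limit=$limit"

  # Assumption: IDs are URL-safe, so the cursor is appended without encoding.
  if [ -n "$param" ] && [ -n "$cursor" ]; then
    url="$url&$param=$cursor"
  fi

  printf '%s\n' "$url"
}

# First page, then the page after a hypothetical cursor.
members_url wrkspc_01AbCdEfGhJkLmNpQrStUvWx 100
members_url wrkspc_01AbCdEfGhJkLmNpQrStUvWx 100 after_id CURSOR_ID
```

Quote the resulting URL when passing it to `curl`, because the shell treats an unquoted literal `&` as a background operator and `?` as a glob character.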

## Headers

- `"anthropic-version": optional string`

  The version of the Claude API you want to use.

  For details, see [versioning and version history](https://platform.claude.com/docs/en/api/versioning?sdk=http).

## Returns

- `data: array of BetaWorkspaceMember`

  - `type: "workspace_member"`

    Object type.

    For Workspace Members, this is always `"workspace_member"`.

    default: workspace_member

  - `user_id: string`

    ID of the User.

  - `workspace_id: string`

    ID of the Workspace.

  - `workspace_role: BetaWorkspaceRole`

    Role of the Workspace Member.

    - `"workspace_admin"`

    - `"workspace_billing"`

    - `"workspace_developer"`

    - `"workspace_restricted_developer"`

    - `"workspace_user"`

- `first_id: string or null`

  First ID in the `data` list. Can be used as the `before_id` for the previous page.

- `has_more: boolean`

  Indicates whether more results exist in the requested page direction.

- `last_id: string or null`

  Last ID in the `data` list. Can be used as the `after_id` for the next page.
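
Together, `has_more` and `last_id` let a client walk forward through every page. This minimal sketch prints each member's `user_id`, using the same headers as the Example section. The function name `list_all_members` is hypothetical. It extracts fields with text matching rather than a JSON parser, which assumes that IDs contain no escaped quotes and need no URL encoding.

```bash
# Hypothetical helper: prints the user_id of every member, one per line.
# Usage: list_all_members WORKSPACE_ID  (requires ANTHROPIC_API_KEY)
list_all_members() {
  local base="https://api.anthropic.com/v1/organizations/workspaces/$1/members"
  local query="limit=1000"
  local page last_id

  while :; do
    # --fail makes curl exit non-zero on HTTP errors, which ends the loop.
    page=$(curl --silent --show-error --fail "$base?$query" \
      -H 'anthropic-version: 2026-10-21' \
      -H "Authorization: Bearer $ANTHROPIC_API_KEY") || return 1

    # Assumption: IDs contain no escaped quotes, so text matching is enough.
    printf '%s\n' "$page" | grep -o '"user_id": *"[^"]*"' | cut -d'"' -f4

    # Stop when has_more is not true.
    case "$page" in
      *'"has_more":true'*|*'"has_more": true'*) ;;
      *) break ;;
    esac

    # last_id is empty here when the response value is null.
    last_id=$(printf '%s\n' "$page" | sed -n 's/.*"last_id": *"\([^"]*\)".*/\1/p')
    [ -n "$last_id" ] || break

    # Use last_id as the cursor for the next page.
    query="limit=1000&after_id=$last_id"
  done
}
```

Call it as `list_all_members "$WORKSPACE_ID"`. Requesting the maximum `limit` of `1000` keeps the number of requests low. To page backward instead, send `first_id` as `before_id`.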

## Example

```bash
# Requires WORKSPACE_ID and ANTHROPIC_API_KEY to be set in the shell.
curl "https://api.anthropic.com/v1/organizations/workspaces/$WORKSPACE_ID/members" \
    -H 'anthropic-version: 2026-10-21' \
    -H "Authorization: Bearer $ANTHROPIC_API_KEY"
```

### Response (200)

```json
{
  "data": [
    {
      "type": "workspace_member",
      "user_id": "user_01WxYzAbCdEfGhJkMnPqRsTu",
      "workspace_id": "wrkspc_01AbCdEfGhJkLmNpQrStUvWx",
      "workspace_role": "workspace_admin"
    }
  ],
  "first_id": "first_id",
  "has_more": true,
  "last_id": "last_id"
}
```
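
The endpoint lists no role filter among its query parameters, so a client can filter on `workspace_role` itself. This minimal sketch applies that filter to the sample response above. The function name `users_with_role` is hypothetical, and the text matching assumes that member objects stay flat (no nested objects or braces inside values).

```bash
# Hypothetical helper: reads a response on stdin and prints the user_id
# of each member whose workspace_role equals the first argument.
users_with_role() {
  # Assumption: member objects are flat, so splitting on "}" puts each
  # member on its own line.
  tr -d '\n' | tr '}' '\n' |
    grep "\"workspace_role\": *\"$1\"" |
    sed -n 's/.*"user_id": *"\([^"]*\)".*/\1/p'
}

users_with_role workspace_admin <<'EOF'
{
  "data": [
    {
      "type": "workspace_member",
      "user_id": "user_01WxYzAbCdEfGhJkMnPqRsTu",
      "workspace_id": "wrkspc_01AbCdEfGhJkLmNpQrStUvWx",
      "workspace_role": "workspace_admin"
    }
  ],
  "first_id": "first_id",
  "has_more": true,
  "last_id": "last_id"
}
EOF
# prints: user_01WxYzAbCdEfGhJkMnPqRsTu
```

The pattern includes the surrounding quotes, so it matches the whole role value. A JSON parser such as `jq` is the more robust choice where one is available.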