---
title: List Workspace Rate Limits
url: https://platform.claude.com/docs/en/api/beta/organization/workspaces/rate_limits/list
---

# List Workspace Rate Limits

**GET** `/v1/organizations/workspaces/{workspace_id}/rate_limits`

List a workspace's rate limits.

By default, the response includes only the groups and limiter types that
have a workspace-level override. With `include_inherited=true`, it includes
every group the workspace can see that has organization-level limits, and
lists both the values inherited from the organization and the workspace's
own overrides. Each value's `source` indicates whether it is inherited or
an override.
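
A minimal sketch of telling inherited values apart from overrides. It reuses the URL and headers from the Example section and assumes `jq` is installed and that `WORKSPACE_ID` and `ANTHROPIC_API_KEY` are set. The function name `list_limits_with_source` is hypothetical.

```bash
# Hypothetical helper: print one tab-separated row per limiter value
# (group, limiter type, value, source).
# Assumes jq is installed and WORKSPACE_ID and ANTHROPIC_API_KEY are set.
list_limits_with_source() {
  # -G sends the -d data as a query string on a GET request.
  # Only model groups have a display_name, so fall back to the group type.
  curl -sS --fail -G "https://api.anthropic.com/v1/organizations/workspaces/$WORKSPACE_ID/rate_limits" \
      -d 'include_inherited=true' \
      -H 'anthropic-version: 2026-10-21' \
      -H "Authorization: Bearer $ANTHROPIC_API_KEY" |
    jq -r '.data[]
           | (.group.display_name // .group.type) as $group
           | .limits[]
           | [$group, .type, .value, .source.type]
           | @tsv'
}
```

Rows ending in `workspace` are overrides; rows ending in `organization` are inherited.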

When `limit` is omitted, every matching entry is returned in a single
page. When `limit` truncates the result, pass the response's `next_page`
value as the `page` parameter to fetch the remaining entries.
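
One way to follow the cursor, sketched under the assumption that `jq` is installed and `WORKSPACE_ID` and `ANTHROPIC_API_KEY` are set. The function name `fetch_all_rate_limits` is hypothetical and the page size of `100` is an arbitrary choice.

```bash
# Hypothetical helper: print every entry as one compact JSON object per line.
# Assumes jq is installed and WORKSPACE_ID and ANTHROPIC_API_KEY are set.
fetch_all_rate_limits() {
  page=''
  while :; do
    # The ${page:+...} expansion adds the cursor only once one is known.
    # The cursor is opaque, so it is URL-encoded and passed back unchanged.
    # limit=100 is an arbitrary page size within the allowed 1 to 1000.
    response=$(curl -sS --fail -G "https://api.anthropic.com/v1/organizations/workspaces/$WORKSPACE_ID/rate_limits" \
        -d 'limit=100' \
        ${page:+--data-urlencode "page=$page"} \
        -H 'anthropic-version: 2026-10-21' \
        -H "Authorization: Bearer $ANTHROPIC_API_KEY") || return 1

    printf '%s\n' "$response" | jq -c '.data[]'

    # A null next_page yields an empty string, which ends the loop.
    page=$(printf '%s\n' "$response" | jq -r '.next_page // empty')
    [ -n "$page" ] || break
  done
}
```

The loop stops when `next_page` is `null` rather than when a page looks short, since `null` is the documented signal that no entries remain.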

## Path parameters

- `workspace_id: string`

  The ID of the workspace.

## Query parameters

- `group_type: optional "batch" or "files" or "model_group" or 3 more`

  Filter by group type.

  - `"batch"`

  - `"files"`

  - `"model_group"`

  - `"skills"`

  - `"token_count"`

  - `"web_search"`

- `include_inherited: optional boolean`

  Also list the limiter values the workspace inherits from the organization, including groups with no workspace-level override.

  default: false

- `limit: optional number`

  Maximum number of items to return per page. Ranges from `1` to `1000`.

  When omitted, every remaining entry is returned in a single page and `next_page` is `null`.

  minimum: 1, maximum: 1000

- `page: optional string`

  Opaque cursor from a previous response's `next_page`.
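
The query parameters above can be combined in one request. This sketch filters by `group_type` and rejects values outside the listed set before calling the API. The function name `list_group_limits` is hypothetical, and it assumes `WORKSPACE_ID` and `ANTHROPIC_API_KEY` are set and that booleans are sent as the literal strings `true` and `false`.

```bash
# Hypothetical helper. Usage: list_group_limits GROUP_TYPE [INCLUDE_INHERITED]
# Assumes WORKSPACE_ID and ANTHROPIC_API_KEY are set.
list_group_limits() {
  # Accept only the group types listed on this page.
  case "$1" in
    batch|files|model_group|skills|token_count|web_search) ;;
    *) echo "unsupported group_type: $1" >&2; return 2 ;;
  esac

  # include_inherited falls back to false, matching the documented default.
  # Assumption: booleans are sent as the strings "true" and "false".
  curl -sS --fail -G "https://api.anthropic.com/v1/organizations/workspaces/$WORKSPACE_ID/rate_limits" \
      -d "group_type=$1" \
      -d "include_inherited=${2:-false}" \
      -H 'anthropic-version: 2026-10-21' \
      -H "Authorization: Bearer $ANTHROPIC_API_KEY"
}
```

For example, `list_group_limits model_group true` requests model-group entries, including inherited values.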

## Headers

- `"anthropic-version": optional string`

  The version of the Claude API you want to use.

  Read more about [versioning and our version history](https://platform.claude.com/docs/en/api/versioning?sdk=http).

## Returns

- `data: array of BetaWorkspaceRateLimit`

  Rate-limit entries for the workspace. By default, there is one entry per group with at least one override. With `include_inherited` set to `true`, there is one entry per group the workspace can see that has organization-level limits.

  - `type: "workspace_rate_limit"`

    Object type. Always `workspace_rate_limit` for workspace rate-limit entries.

    default: workspace_rate_limit

  - `group: BetaOrganizationRateLimitModelGroup or BetaOrganizationRateLimitBatchGroup or BetaOrganizationRateLimitTokenCountGroup or 3 more`

    The rate-limit group this entry's limits apply to.

    - `BetaOrganizationRateLimitModelGroup object`

      - `type: "model_group"`

        Always `model_group`: a family of models.

        default: model_group

      - `id: string`

        Opaque identifier of the rate-limit group (for example, `rlg_01VPTCmyiu5ZLsWkcxYG2pY8`). It is the same in every organization and never changes, unlike the entry's own identifier, which differs per organization.

      - `display_name: string`

        Human-readable name of the model group (for example, `Claude Sonnet 4.x`). For display only; it may change.

    - `BetaOrganizationRateLimitBatchGroup object`

      - `type: "batch"`

        Always `batch`: the Message Batches API.

        default: batch

      - `id: string`

        Opaque identifier of the rate-limit group (for example, `rlg_01VPTCmyiu5ZLsWkcxYG2pY8`). It is the same in every organization and never changes, unlike the entry's own identifier, which differs per organization.

    - `BetaOrganizationRateLimitTokenCountGroup object`

      - `type: "token_count"`

        Always `token_count`: the Token Count API.

        default: token_count

      - `id: string`

        Opaque identifier of the rate-limit group (for example, `rlg_01VPTCmyiu5ZLsWkcxYG2pY8`). It is the same in every organization and never changes, unlike the entry's own identifier, which differs per organization.

    - `BetaOrganizationRateLimitFilesGroup object`

      - `type: "files"`

        Always `files`: the Files API.

        default: files

      - `id: string`

        Opaque identifier of the rate-limit group (for example, `rlg_01VPTCmyiu5ZLsWkcxYG2pY8`). It is the same in every organization and never changes, unlike the entry's own identifier, which differs per organization.

    - `BetaOrganizationRateLimitSkillsGroup object`

      - `type: "skills"`

        Always `skills`: the Skills API.

        default: skills

      - `id: string`

        Opaque identifier of the rate-limit group (for example, `rlg_01VPTCmyiu5ZLsWkcxYG2pY8`). It is the same in every organization and never changes, unlike the entry's own identifier, which differs per organization.

    - `BetaOrganizationRateLimitWebSearchGroup object`

      - `type: "web_search"`

        Always `web_search`: the Messages API web search tool.

        default: web_search

      - `id: string`

        Opaque identifier of the rate-limit group (for example, `rlg_01VPTCmyiu5ZLsWkcxYG2pY8`). It is the same in every organization and never changes, unlike the entry's own identifier, which differs per organization.

  - `limits: array of BetaWorkspaceRateLimitValue`

    The workspace's limiter values for this group. By default only the limiter types with a workspace-level override are listed. With `include_inherited` set to `true`, the limiter types the workspace inherits from the organization are listed too, each marked by `source`.

    - `type: string`

      The limiter type (for example, `requests_per_minute` or `input_tokens_per_minute_cache_aware`).

    - `org_limit: number or null`

      The organization-level value for the same limiter type, for reference. `null` when the organization has no limit configured for this limiter type.

    - `source: BetaWorkspaceRateLimitWorkspaceSource or BetaWorkspaceRateLimitOrganizationSource`

      Where `value` comes from. `organization` values are listed only when `include_inherited` is `true`, and then `value` equals `org_limit`.

      - `BetaWorkspaceRateLimitWorkspaceSource object`

        - `type: "workspace"`

          Always `workspace`: a workspace-level override is stored.

          default: workspace

      - `BetaWorkspaceRateLimitOrganizationSource object`

        - `type: "organization"`

          Always `organization`: no workspace-level override is stored, so the organization's value applies.

          default: organization

    - `value: number`

      The workspace's value for this limiter type: the workspace-level override when `source.type` is `workspace`, otherwise the organization's value.

  - `models: array of string or null`

    Model names this entry's limits apply to, including aliases. `null` when `group.type` is not `"model_group"`. The list covers the models this workspace has access to, so it can differ between workspaces.

  - `rate_limit_id: string`

    The `id` of the organization-level RateLimit entry that this workspace entry applies to.

  - `workspace_id: string`

    The ID of the workspace this entry applies to.

- `next_page: string or null`

  Opaque cursor for the next page of results, or `null` when no entries remain beyond this response.

## Example

```bash
curl "https://api.anthropic.com/v1/organizations/workspaces/$WORKSPACE_ID/rate_limits" \
    -H 'anthropic-version: 2026-10-21' \
    -H "Authorization: Bearer $ANTHROPIC_API_KEY"
```

### Response (200)

```json
{
  "data": [
    {
      "group": {
        "id": "id",
        "display_name": "display_name",
        "type": "model_group"
      },
      "limits": [
        {
          "org_limit": 0,
          "source": {
            "type": "workspace"
          },
          "type": "type",
          "value": 0
        }
      ],
      "models": [
        "string"
      ],
      "rate_limit_id": "rate_limit_id",
      "type": "workspace_rate_limit",
      "workspace_id": "workspace_id"
    }
  ],
  "next_page": "next_page"
}
```
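
Because `group.id` is the same in every organization and never changes, it can serve as a stable key when comparing responses. A minimal sketch, assuming `jq` is installed; the function name `limits_by_group_id` is hypothetical.

```bash
# Hypothetical helper: reshape a response body on stdin into
# { group id: { limiter type: value } }. Assumes jq is installed.
limits_by_group_id() {
  # "add // {}" merges the objects and yields {} for an empty array.
  jq -c '[.data[]
          | {(.group.id): (.limits | map({(.type): .value}) | add // {})}]
         | add // {}'
}
```

Applied to the placeholder response above, this prints `{"id":{"type":0}}`. Keying on `group.id` rather than `display_name` avoids breakage if the display name changes.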

## Example (Claude Platform on AWS)

```bash
# --aws-sigv4 requires curl 7.75.0 or later.
curl "https://aws-external-anthropic.$AWS_REGION.api.aws/v1/organizations/workspaces/$WORKSPACE_ID/rate_limits" \
    -H 'anthropic-version: 2026-10-21' \
    --aws-sigv4 "aws:amz:$AWS_REGION:aws-external-anthropic" \
    --user "$AWS_ACCESS_KEY_ID:$AWS_SECRET_ACCESS_KEY" \
    -H "x-amz-security-token: $AWS_SESSION_TOKEN" \
    -H "anthropic-workspace-id: $ANTHROPIC_AWS_WORKSPACE_ID"
```

## Example (Google Cloud, Anthropic managed)

```bash
curl "https://claude.googleapis.com/v1/projects/$ANTHROPIC_GOOGLE_CLOUD_PROJECT/locations/global/claudeOrganization/invoke/v1/organizations/workspaces/$WORKSPACE_ID/rate_limits" \
    -H 'anthropic-version: 2026-10-21' \
    -H "Authorization: Bearer $(gcloud auth application-default print-access-token)"
```