---
title: List Workspaces
url: https://platform.claude.com/docs/en/api/beta/organization/workspaces/list
---

# List Workspaces

**GET** `/v1/organizations/workspaces`

Returns a paginated list of the Workspaces in the organization.

## Query parameters

- `after_id: optional string`

  ID of the object to use as a cursor for pagination. When provided, returns the page of results immediately after this object.

- `before_id: optional string`

  ID of the object to use as a cursor for pagination. When provided, returns the page of results immediately before this object.

- `"ids[]": optional array of string`

  Return only the Workspaces with these IDs. Accepts at most 100 IDs. `include_archived` and `include_default` still apply, and IDs of Workspaces the caller can't list are left out of the results.

- `include_archived: optional boolean`

  Whether to include archived Workspaces in the response.

  default: false

- `include_default: optional boolean`

  Whether to include the organization's default Workspace in the response.

  default: false

- `limit: optional number`

  Number of items to return per page.

  Defaults to `20`. Ranges from `1` to `1000`.

  default: 20, minimum: 1, maximum: 1000

- `"user_profile_ids[]": optional array of string`

  Return only the Workspaces that have one of these user profiles (`uprof_...`) attached. Accepts at most 10 IDs. `before_id` isn't accepted with this filter; page forward with `after_id` instead.

  maxItems: 10
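
A minimal sketch of the `ids[]` filter, assuming array parameters are sent by repeating the key once per value. The function name `list_workspaces_by_id` is hypothetical; the URL and headers follow this page's example request.

```bash
# Hypothetical helper: list only the Workspaces whose IDs are passed as arguments.
list_workspaces_by_id() {
  # ids[] accepts at most 100 values.
  if [ "$#" -eq 0 ] || [ "$#" -gt 100 ]; then
    echo "expected between 1 and 100 Workspace IDs" >&2
    return 1
  fi

  # Replace each ID argument with a --data-urlencode pair.
  # Assumption: arrays are encoded as repeated ids[]=VALUE keys.
  for id in "$@"; do
    set -- "$@" --data-urlencode "ids[]=$id"
    shift
  done

  # -G sends the data as a query string on a GET request.
  curl -sS --fail -G https://api.anthropic.com/v1/organizations/workspaces \
      -H 'anthropic-version: 2026-10-21' \
      -H "Authorization: Bearer $ANTHROPIC_API_KEY" \
      --data-urlencode 'include_archived=true' \
      --data-urlencode 'include_default=true' \
      --data-urlencode 'limit=100' \
      "$@"
}
```

Both `include_*` flags are set so that a requested archived or default Workspace isn't filtered out, and `limit=100` leaves room for every requested ID on one page instead of the default 20. The same pattern should work for `user_profile_ids[]` with its cap of 10.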

## Headers

- `"anthropic-version": optional string`

  The version of the Claude API you want to use.

  Read more about [versioning and the version history](https://platform.claude.com/docs/en/api/versioning?sdk=http).

- `"anthropic-beta": optional array of AnthropicBeta`

  Send `efs-2026-10-01` in this header to use this endpoint's beta features: additional parameters, accepted values, and response fields.

  - `string`

  - `"computer-use-2024-10-22"`

  - `"computer-use-2025-01-24"`

  - `"output-128k-2025-02-19"`

  - `"mcp-client-2025-04-04"`

  - `"mcp-client-2025-11-20"`

  - `"dev-full-thinking-2025-05-14"`

  - `"interleaved-thinking-2025-05-14"`

  - `"code-execution-2025-05-22"`

  - `"context-1m-2025-08-07"`

  - `"context-management-2025-06-27"`

  - `"model-context-window-exceeded-2025-08-26"`

  - `"fast-mode-2026-02-01"`

  - `"output-300k-2026-03-24"`

  - `"user-profiles-2026-03-24"`

  - `"user-profiles-2026-08-18"`

  - `"user-profiles-2026-09-04"`

  - `"advisor-tool-2026-03-01"`

  - `"managed-agents-2026-04-01"`

  - `"dreaming-2026-04-21"`

  - `"thinking-token-count-2026-05-13"`

  - `"server-side-fallback-2026-06-01"`

  - `"server-side-fallback-2026-07-01"`

  - `"fallback-credit-2026-06-01"`

  - `"fallback-credit-2026-07-01"`

  - `"agent-memory-2026-07-22"`

  - `"mid-conversation-tool-changes-2026-07-01"`

  - `"compact-2026-01-12"`

  - `"computer-use-2025-11-24"`

  - `"mcp-tunnels-2026-06-22"`

  - `"structured-outputs-2025-11-13"`

  - `"task-budgets-2026-03-13"`

  - `"thinking-display-updates-2026-08-18"`

  - `"mid-conversation-output-config-2026-07-01"`

  - `"thinking-binding-controls-2026-08-01"`

  - `"mid-conversation-system-clear-at-2026-08-21"`

  - `"compact-2026-09-04"`

  - `"inline-tools-2026-09-15"`

  - `"mcp-client-2026-09-15"`

  - `"ce-plugins-2026-09-01"`

  - `"spend-limit-reads-2026-09-26"`

  - `"telemetry-destinations-2026-08-11"`

  - `"webhooks-2026-10-07"`

  - `"admin-user-sign-out-2026-10-08"`

  - `"message-threads-2026-08-12"`

  - `"analytics-usage-cost-2026-08-24"`

  - `"experimental-claude-tag-2026-10-21"`

  - `"admin-ip-allowlist-2026-10-22"`

  - `"ce-claude-code-managed-settings-2026-10-06"`

  - `"ce-connectors-2026-09-16"`

  - `"ce-project-tags-2026-10-09"`

  - `"efs-2026-10-01"`

  - `"google-managed-data-controls-2026-09-01"`

  - `"mcp-client-2026-11-21"`

  - `"platform-efs-attestation-2026-11-05"`

  - `"resumption-2026-10-08"`

  - `"thinking-display-titles-2026-12-01"`

  - `"user-profiles-billing-2026-10-01"`

## Returns

- `data: array of BetaWorkspace`

  - `type: "workspace"`

    Object type.

    For Workspaces, this is always `"workspace"`.

    default: workspace

  - `id: string`

    ID of the Workspace.

  - `archived_at: string or null`

    RFC 3339 datetime string indicating when the Workspace was archived, or `null` if the Workspace is not archived.

    format: date-time

  - `compartment_id: string`

    Identifier for this Workspace's encryption compartment. When you configure an
    AWS KMS customer-managed encryption key (CMEK) that isn't bound to a user
    profile, reference this value in your KMS key-policy condition so the key is
    scoped to this compartment. On GCP and Azure, Anthropic enforces the compartment
    binding automatically, so you do not need to reference this value in your key
    configuration.

    See the CMEK integration guide for the required key configuration. Unless your
    organization is on Claude Platform on AWS, that configuration includes a
    separate value used during key validation. Claude Platform on AWS has no
    separate validation value: your organization's own key is validated against
    this Workspace's `compartment_id` when the key is attached. If the key policy
    uses the compartment condition, add this value to the policy before attaching
    the key.

  - `created_at: string`

    RFC 3339 datetime string indicating when the Workspace was created.

    format: date-time

  - `data_residency: BetaDataResidency`

    Data residency configuration.

    - `allowed_inference_geos: array of BetaAllowedInferenceGeo or "unrestricted"`

      Permitted inference geo values. `"unrestricted"` means all geos are allowed.

      - `Geos = array of BetaAllowedInferenceGeo`

        - `"global"`

        - `"us"`

      - `"unrestricted"`

    - `default_inference_geo: "global" or "us"`

      Default inference geo applied when requests omit the parameter.

      - `"global"`

      - `"us"`

    - `workspace_geo: "us"`

      Geographic region for Workspace data storage. Immutable after creation.

  - `display_color: string`

    Hex color code representing the Workspace in the Anthropic Console.

  - `external_key_id: string or null`

    ID of the customer-managed encryption key (CMEK) configuration to use for this
    Workspace. Setting this field requires CMEK to be enabled for your
    organization. When set, data stored for this Workspace is encrypted with the
    referenced key. Create key configurations with the External Keys API.

    On Claude Platform on AWS, the value for an AWS KMS key is the key's ARN, and
    your organization's own key must be a single-Region key in the same Region as
    the Workspace. If that key is outside the Workspace's AWS account, it can be
    attached only by updating an active Workspace. On that platform the key is
    validated against this Workspace when it is attached, so a key-policy problem
    is reported as an error on the request that attaches the key.

    This field is write-once: once a key is attached to a Workspace, it cannot be
    detached or replaced. To rotate key material, rotate the underlying key in your
    cloud KMS; the `external_key_id` stays the same.

  - `name: string`

    Name of the Workspace.

  - `tags: map[string]`

    User-defined tags as string key-value pairs. Keys may not begin with `anthropic`.

  - `user_profile_id: string or null`

    ID of the user profile attached to the Workspace, or `null` if it has none. Every inference request through a Workspace that has a user profile must name that profile.

  - `inference_data_privacy: optional BetaInferenceDataPrivacy`

    Where the Workspace's retained inference data and transcript copies go, and whether Anthropic's human review applies. The API returns this object only if you send `efs-2026-10-01` in the `anthropic-beta` header. The object includes `safeguards_storage` even if your organization doesn't have External Storage enabled. Each of the object's other fields appears only if the corresponding feature is enabled.

    - `human_review: optional BetaAnthropicHumanReview`

      The Workspace's human review setting. Human review is off only while `type` is `disabled` and Anthropic's approval remains in effect.

      - `type: "disabled" or "enabled"`

        - `"disabled"`

        - `"enabled"`

    - `safeguards_storage: optional BetaStorageMember`

      Where the data Anthropic's safeguards systems retain for the Workspace goes. `external` sends it to the External Storage that `external_storage_id` names. `internal` means no External Storage: it goes to Anthropic's storage or, on a cloud provider's platform, to that provider's storage. `none` means that the organization's zero data retention applies, even if External Storage is still attached. A recent change may not have taken effect yet.

      - `BetaInternalStorage object`

        No External Storage for this purpose.

        - `type: "internal"`

          default: internal

      - `BetaExternalStorageMember object`

        The organization's External Storage that `external_storage_id` names.

        - `type: "external"`

          default: external

        - `external_storage_id: string`

          The External Storage ID, which starts with `estrg_`. Through Claude Platform on AWS, storage whose `provider_config.type` is `aws` has its bucket ARN as its ID instead: `arn:<partition>:s3:::<bucket_name>`, where `<partition>` is the partition of the bucket's region.

      - `BetaNoStorage object`

        The organization's zero data retention applies. For `safeguards_storage` only.

        - `type: "none"`

          default: none

    - `transcripts_storage: optional BetaStorageMember`

      Where copies of the Workspace's transcripts and its cases (Anthropic's safety findings about those transcripts) go. `external` sends them to the External Storage that `external_storage_id` names. `internal` means no External Storage, so no copies are made. A recent change may not have taken effect yet.

- `first_id: string or null`

  First ID in the `data` list. Can be used as the `before_id` for the previous page.

- `has_more: boolean`

  Indicates whether there are more results in the requested page direction.

- `last_id: string or null`

  Last ID in the `data` list. Can be used as the `after_id` for the next page.
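
The cursor fields can be combined into a forward-paging loop. This is a minimal sketch that assumes `jq` is installed; the function name `list_all_workspaces` is hypothetical, and retries are left out.

```bash
# Hypothetical helper: print every Workspace as one JSON object per line.
# Assumption: jq is available on PATH.
list_all_workspaces() {
  local after_id='' page
  while :; do
    # after_id is omitted on the first request and sent on later ones.
    page=$(curl -sS --fail -G https://api.anthropic.com/v1/organizations/workspaces \
        -H 'anthropic-version: 2026-10-21' \
        -H "Authorization: Bearer $ANTHROPIC_API_KEY" \
        --data-urlencode 'limit=1000' \
        --data-urlencode 'include_archived=true' \
        --data-urlencode 'include_default=true' \
        ${after_id:+--data-urlencode "after_id=$after_id"}) || return 1

    printf '%s\n' "$page" | jq -c '.data[]'

    # Stop when the API reports no further results in this direction.
    [ "$(printf '%s\n' "$page" | jq -r '.has_more')" = true ] || break

    # last_id becomes the cursor for the next page; stop if it is null.
    after_id=$(printf '%s\n' "$page" | jq -r '.last_id // empty')
    [ -n "$after_id" ] || break
  done
}
```

The loop only moves forward with `after_id`, so it also fits requests that use the `user_profile_ids[]` filter, where `before_id` isn't accepted.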

## Example

```bash
curl https://api.anthropic.com/v1/organizations/workspaces \
    -H 'anthropic-version: 2026-10-21' \
    -H "Authorization: Bearer $ANTHROPIC_API_KEY"
```

### Response (200)

```json
{
  "data": [
    {
      "id": "wrkspc_01AbCdEfGhJkLmNpQrStUvWx",
      "archived_at": "2024-11-01T23:59:27.427722Z",
      "compartment_id": "f8a7b6c5-4d3e-4f1a-8b9c-0d1e2f3a4b5c",
      "created_at": "2024-10-30T23:58:27.427722Z",
      "data_residency": {
        "allowed_inference_geos": "unrestricted",
        "default_inference_geo": "global",
        "workspace_geo": "us"
      },
      "display_color": "#6C5BB9",
      "external_key_id": "ekey_01SDCCSbTxrXDpWc1phhtcfK",
      "name": "Workspace Name",
      "tags": {
        "env": "prod",
        "team": "platform"
      },
      "type": "workspace",
      "user_profile_id": "uprof_01SDCCSbTxrXDpWc1phhtcfK",
      "inference_data_privacy": {
        "human_review": {
          "type": "disabled"
        },
        "safeguards_storage": {
          "type": "internal"
        },
        "transcripts_storage": {
          "type": "internal"
        }
      }
    }
  ],
  "first_id": "first_id",
  "has_more": true,
  "last_id": "last_id"
}
```
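
Several fields vary in shape: `archived_at` can be `null`, `allowed_inference_geos` is an array or a string, and `inference_data_privacy` is absent without the `efs-2026-10-01` beta. A minimal sketch that handles these cases, assuming `jq` is installed; the function name `summarize_workspaces` and the `-` placeholder are hypothetical.

```bash
# Hypothetical helper: read a response on stdin, print one tab-separated row
# per Workspace (id, name, status, allowed geos, safeguards storage).
# Assumption: jq is available on PATH.
summarize_workspaces() {
  jq -r '
    .data[]
    | [
        .id,
        .name,
        # archived_at is null for Workspaces that are not archived.
        (if .archived_at == null then "active" else "archived" end),
        # Either an array of geos or the string "unrestricted".
        (.data_residency.allowed_inference_geos
          | if type == "array" then join(",") else . end),
        # Missing without the beta header; only "external" carries an ID.
        (.inference_data_privacy.safeguards_storage
          | if . == null then "-"
            elif .type == "external" then "external:\(.external_storage_id)"
            else .type end)
      ]
    | @tsv'
}
```

Pipe a response body into it, for example `summarize_workspaces < response.json`, where `response.json` is a hypothetical file holding the JSON.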

## Example (Claude Platform on AWS)

```bash
curl "https://aws-external-anthropic.$AWS_REGION.api.aws/v1/organizations/workspaces" \
    -H 'anthropic-version: 2026-10-21' \
    --aws-sigv4 "aws:amz:$AWS_REGION:aws-external-anthropic" \
    --user "$AWS_ACCESS_KEY_ID:$AWS_SECRET_ACCESS_KEY" \
    -H "x-amz-security-token: $AWS_SESSION_TOKEN" \
    -H "anthropic-workspace-id: $ANTHROPIC_AWS_WORKSPACE_ID"
```

## Example (Google Cloud, Anthropic managed)

```bash
curl "https://claude.googleapis.com/v1/projects/$ANTHROPIC_GOOGLE_CLOUD_PROJECT/locations/global/claudeOrganization/invoke/v1/organizations/workspaces" \
    -H 'anthropic-version: 2026-10-21' \
    -H "Authorization: Bearer $(gcloud auth application-default print-access-token)"
```