---
title: List Workspaces For Service Account
url: https://platform.claude.com/docs/en/api/beta/organization/service_accounts/workspaces/list
---

# List Workspaces For Service Account

**GET** `/v1/organizations/service_accounts/{service_account_id}/workspaces`

**Requires an OAuth access token with the `org:admin` scope**, from `ant auth login --scope org:admin` or a workload identity federation rule; Admin API keys are not accepted. See [Manage WIF with the Admin API](https://platform.claude.com/docs/en/manage-claude/wif-admin-api?sdk=http).

List the workspaces a service account is a member of.

Each entry includes the service account's `workspace_role` in that
workspace. To paginate, set `limit` and pass the previous response's
`next_page` cursor as `page`.

When the service account has no explicit default-workspace membership, the
implicit (`implicit: true`) membership is returned as the first entry on
the first page. With `limit=1`, the first page may therefore contain up to
2 entries (the implicit entry plus one explicit membership) so that a
pagination cursor can be derived.

Memberships are returned only while the service account is active. Without
a `page` cursor, a request for an archived service account returns an empty
list. A `page` cursor that does not match an active membership returns a
400 invalid-request error. A cursor stops matching when the membership is
removed, the workspace is deleted, or the service account is archived. To
recover, restart pagination from the first page.
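
The pagination and recovery rules above can be sketched as a loop. This is a minimal sketch, assuming `curl` and `jq` are installed. The function name `list_all_memberships` and the variable `ANTHROPIC_OAUTH_TOKEN` (holding an `org:admin` OAuth access token) are hypothetical, and treating any 400 on a cursor request as a stale cursor, with a single restart, is an assumption rather than documented client behavior.

```bash
# Hypothetical helper: print all memberships as one JSON array.
# Usage: list_all_memberships SERVICE_ACCOUNT_ID [LIMIT]
list_all_memberships() {
  local id="$1" limit="${2:-20}"
  local page="" members="[]" restarted=0 reply status body
  while :; do
    # -w appends the HTTP status code as the last line of the output.
    # ANTHROPIC_OAUTH_TOKEN is an assumed variable name.
    reply=$(curl -sS -G -w '\n%{http_code}' \
      "https://api.anthropic.com/v1/organizations/service_accounts/$id/workspaces" \
      -H "Authorization: Bearer $ANTHROPIC_OAUTH_TOKEN" \
      --data-urlencode "limit=$limit" \
      ${page:+--data-urlencode "page=$page"}) || return 1
    status=$(printf '%s\n' "$reply" | tail -n 1)
    body=$(printf '%s\n' "$reply" | sed '$d')

    # Assumption: a 400 on a cursor request means the cursor is stale.
    # Discard partial results and restart from the first page, once.
    if [ "$status" = 400 ] && [ -n "$page" ] && [ "$restarted" -eq 0 ]; then
      page=""
      members="[]"
      restarted=1
      continue
    fi
    if [ "$status" != 200 ]; then
      printf 'request failed with HTTP %s: %s\n' "$status" "$body" >&2
      return 1
    fi

    # Append this page's entries, then read the next cursor (empty when null).
    members=$(printf '%s' "$body" | jq -c --argjson acc "$members" '$acc + .data')
    page=$(printf '%s' "$body" | jq -r '.next_page // empty')
    [ -n "$page" ] || break
  done
  printf '%s\n' "$members"
}
```

The loop stops on a null `next_page` rather than on a short page, because the page size can differ from `limit`. If the cursor went stale because the service account was archived, the restarted request has no cursor and the function prints an empty array.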

## Path parameters

- `service_account_id: string`

  Tagged ID (`svac_...`) of the service account.

## Query parameters

- `limit: optional number`

  Number of results per page.

  default: 20, minimum: 1, maximum: 100

- `page: optional string`

  Opaque cursor from a previous response's `next_page`.
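
One way to send these parameters is sketched here for a single page. The function name `get_workspaces_page` and the variable `ANTHROPIC_OAUTH_TOKEN` (holding an `org:admin` OAuth access token) are hypothetical, and checking the `limit` range on the client is an optional convenience, not something the API requires.

```bash
# Hypothetical helper: fetch one page of memberships.
# Usage: get_workspaces_page SERVICE_ACCOUNT_ID [LIMIT] [PAGE]
get_workspaces_page() {
  local id="$1" limit="${2:-20}" page="${3:-}"

  # Reject values outside the documented 1 to 100 range before calling the API.
  case "$limit" in
    *[!0-9]*) echo "limit must be an integer" >&2; return 2 ;;
  esac
  if [ "$limit" -lt 1 ] || [ "$limit" -gt 100 ]; then
    echo "limit must be between 1 and 100" >&2
    return 2
  fi

  # -G moves the --data-urlencode values into the query string.
  # The page parameter is sent only when a cursor was given.
  # ANTHROPIC_OAUTH_TOKEN is an assumed variable name.
  curl -sS -G \
    "https://api.anthropic.com/v1/organizations/service_accounts/$id/workspaces" \
    -H "Authorization: Bearer $ANTHROPIC_OAUTH_TOKEN" \
    --data-urlencode "limit=$limit" \
    ${page:+--data-urlencode "page=$page"}
}
```

Because the cursor is opaque, the sketch URL-encodes it and passes it back unchanged instead of parsing it.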

## Headers

- `"anthropic-version": optional string`

  The version of the Claude API you want to use.

  For details and the version history, see [API versioning](https://platform.claude.com/docs/en/api/versioning?sdk=http).

- `"anthropic-beta": optional array of AnthropicBeta`

  Optional header that specifies one or more beta versions to use.

  - `string`

  - `"computer-use-2024-10-22"`

  - `"computer-use-2025-01-24"`

  - `"output-128k-2025-02-19"`

  - `"mcp-client-2025-04-04"`

  - `"mcp-client-2025-11-20"`

  - `"dev-full-thinking-2025-05-14"`

  - `"interleaved-thinking-2025-05-14"`

  - `"code-execution-2025-05-22"`

  - `"context-1m-2025-08-07"`

  - `"context-management-2025-06-27"`

  - `"model-context-window-exceeded-2025-08-26"`

  - `"fast-mode-2026-02-01"`

  - `"output-300k-2026-03-24"`

  - `"user-profiles-2026-03-24"`

  - `"user-profiles-2026-08-18"`

  - `"user-profiles-2026-09-04"`

  - `"advisor-tool-2026-03-01"`

  - `"managed-agents-2026-04-01"`

  - `"dreaming-2026-04-21"`

  - `"thinking-token-count-2026-05-13"`

  - `"server-side-fallback-2026-06-01"`

  - `"server-side-fallback-2026-07-01"`

  - `"fallback-credit-2026-06-01"`

  - `"fallback-credit-2026-07-01"`

  - `"agent-memory-2026-07-22"`

  - `"mid-conversation-tool-changes-2026-07-01"`

  - `"compact-2026-01-12"`

  - `"computer-use-2025-11-24"`

  - `"mcp-tunnels-2026-06-22"`

  - `"structured-outputs-2025-11-13"`

  - `"task-budgets-2026-03-13"`

  - `"thinking-display-updates-2026-08-18"`

  - `"mid-conversation-output-config-2026-07-01"`

  - `"thinking-binding-controls-2026-08-01"`

  - `"mid-conversation-system-clear-at-2026-08-21"`

  - `"compact-2026-09-04"`

  - `"inline-tools-2026-09-15"`

  - `"mcp-client-2026-09-15"`

  - `"ce-plugins-2026-09-01"`

  - `"spend-limit-reads-2026-09-26"`

  - `"telemetry-destinations-2026-08-11"`

  - `"webhooks-2026-10-07"`

  - `"admin-user-sign-out-2026-10-08"`

  - `"message-threads-2026-08-12"`

  - `"analytics-usage-cost-2026-08-24"`

  - `"experimental-claude-tag-2026-10-21"`

  - `"admin-ip-allowlist-2026-10-22"`

  - `"ce-claude-code-managed-settings-2026-10-06"`

  - `"ce-connectors-2026-09-16"`

  - `"ce-project-tags-2026-10-09"`

  - `"efs-2026-10-01"`

  - `"google-managed-data-controls-2026-09-01"`

  - `"mcp-client-2026-11-21"`

  - `"platform-efs-attestation-2026-11-05"`

  - `"resumption-2026-10-08"`

  - `"thinking-display-titles-2026-12-01"`

  - `"user-profiles-billing-2026-10-01"`
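
Since `anthropic-beta` is an array, a request may need to carry several values. A minimal sketch follows, assuming the values are sent as one comma-separated header. The helper name `beta_header` is hypothetical, and the two beta names in the usage comment are picked from the list only for illustration; this page does not say that this endpoint needs either of them.

```bash
# Hypothetical helper: join beta names into a single header line.
# Assumption: multiple values are separated by commas.
beta_header() {
  local IFS=,
  printf 'anthropic-beta: %s\n' "$*"
}

beta_header compact-2026-01-12 fast-mode-2026-02-01
# prints: anthropic-beta: compact-2026-01-12,fast-mode-2026-02-01
```

The result can be passed to `curl` as `-H "$(beta_header compact-2026-01-12 fast-mode-2026-02-01)"`.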

## Returns

- `data: array of BetaServiceAccountWorkspaceMember`

  - `type: "service_account_workspace_member"`

    default: service_account_workspace_member

  - `created_by_actor_id: string or null`

    Tagged ID (`user_...`/`svac_...`) of the actor who created this membership.

  - `implicit: boolean or null`

    True when this is the implicit default-workspace membership, which every service account has when it has no explicit default-workspace membership. Implicit memberships have the role `workspace_user` and cannot be removed.

  - `service_account_id: string`

    Tagged service account ID (`svac_...`).

  - `workspace_id: string`

    Tagged workspace ID (`wrkspc_...`).

  - `workspace_role: BetaWorkspaceRole`

    Role of the service account in this workspace. Service accounts cannot hold the `workspace_billing` role.

    - `"workspace_admin"`

    - `"workspace_billing"`

    - `"workspace_developer"`

    - `"workspace_restricted_developer"`

    - `"workspace_user"`

- `next_page: string or null`

  Opaque cursor for the next page, or null if there are no more results.
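
Because implicit memberships cannot be removed, a caller may want to see only the explicit ones. This is a small sketch, assuming `jq` is installed. The function name `explicit_memberships` is hypothetical, and treating `implicit: null` as explicit is an assumption.

```bash
# Hypothetical helper: read a response body on stdin and print one
# tab-separated "workspace_id, workspace_role" line per explicit membership.
explicit_memberships() {
  # Assumption: only implicit == true marks the implicit membership,
  # so both false and null pass the filter.
  jq -r '.data[]
    | select(.implicit != true)
    | [.workspace_id, .workspace_role]
    | @tsv'
}
```

Pipe a response body into it, for example `explicit_memberships < response.json`, where `response.json` is a hypothetical file holding a saved response.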

## Example

```bash
curl https://api.anthropic.com/v1/organizations/service_accounts/$SERVICE_ACCOUNT_ID/workspaces \
    -H 'anthropic-version: 2026-10-21' \
    -H "Authorization: Bearer $ANTHROPIC_API_KEY"
```

### Response (200)

```json
{
  "data": [
    {
      "created_by_actor_id": "created_by_actor_id",
      "implicit": true,
      "service_account_id": "service_account_id",
      "type": "service_account_workspace_member",
      "workspace_id": "workspace_id",
      "workspace_role": "workspace_admin"
    }
  ],
  "next_page": "next_page"
}
```