---
title: Managed Settings
url: https://platform.claude.com/docs/en/api/beta/organization/claude_code/managed_settings
---

# Managed Settings

## Domain types

### Beta CMEK Feature Unsupported Error Details

- `BetaCMEKFeatureUnsupportedErrorDetails object`

  - `error_code: "cmek_feature_unsupported"`

### Beta RBAC Group Managed Settings Not Found Error Details

- `BetaRBACGroupManagedSettingsNotFoundErrorDetails object`

  - `error_code: "rbac_group_managed_settings_not_found"`

### Beta RBAC Group Order Limit Exceeded Error Details

- `BetaRBACGroupOrderLimitExceededErrorDetails object`

  - `error_code: "rbac_group_order_limit_exceeded"`

### Beta Settings Document Limit Exceeded Error Details

- `BetaSettingsDocumentLimitExceededErrorDetails object`

  - `error_code: "settings_document_limit_exceeded"`

### Beta Settings History Limit Exceeded Error Details

- `BetaSettingsHistoryLimitExceededErrorDetails object`

  - `error_code: "settings_history_limit_exceeded"`

## Errors

### cmek_feature_unsupported

HTTP status 400

- `error_code: "cmek_feature_unsupported"`

  This stored settings document currently cannot be read or replaced. Contact support, or, if you no longer need these settings, delete the group's settings or clear the default.

  - `details: BetaCMEKFeatureUnsupportedErrorDetails`

    - `error_code: "cmek_feature_unsupported"`

### rbac_group_order_limit_exceeded

HTTP status 400

- `error_code: "rbac_group_order_limit_exceeded"`

  The RBAC Group order already contains the maximum number of groups allowed. Delete another group's settings first.

  - `details: BetaRBACGroupOrderLimitExceededErrorDetails`

    - `error_code: "rbac_group_order_limit_exceeded"`

### settings_document_limit_exceeded

HTTP status 400

- `error_code: "settings_document_limit_exceeded"`

  The organization has reached its limit of settings documents, including unused ones. An owner can remove unused documents in claude.ai. Deleting a group's settings or clearing the default settings also frees a document if nothing else uses it. None of these options works once the organization has also reached its settings history limit.

  - `details: BetaSettingsDocumentLimitExceededErrorDetails`

    - `error_code: "settings_document_limit_exceeded"`

### settings_history_limit_exceeded

HTTP status 400

- `error_code: "settings_history_limit_exceeded"`

  The organization has reached its settings history limit, a cap on stored versions of its settings documents. Nothing in the API or claude.ai lowers the count, so contact support. Creating or deleting group settings, creating or clearing the default settings, and reordering are refused. Changing the mode still works, unless it would copy the organization settings into a new default.

  - `details: BetaSettingsHistoryLimitExceededErrorDetails`

    - `error_code: "settings_history_limit_exceeded"`

### rbac_group_managed_settings_not_found

HTTP status 404

- `error_code: "rbac_group_managed_settings_not_found"`

  This RBAC Group has no Claude Code managed settings.

  - `details: BetaRBACGroupManagedSettingsNotFoundErrorDetails`

    - `error_code: "rbac_group_managed_settings_not_found"`
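
Each of these error codes calls for a different next step, so a script may want to branch on the code instead of the HTTP status alone. A minimal sketch, assuming a hypothetical helper named `settings_error_hint` whose messages paraphrase the descriptions in this section:

```bash
# settings_error_hint is a hypothetical helper, not part of the API.
# It prints a suggested next step for one error_code value.
settings_error_hint() {
  case "$1" in
    cmek_feature_unsupported)
      echo "contact support, or delete the settings if they are no longer needed" ;;
    rbac_group_order_limit_exceeded)
      echo "delete another group's settings first" ;;
    settings_document_limit_exceeded)
      echo "remove unused documents in claude.ai" ;;
    settings_history_limit_exceeded)
      echo "contact support" ;;
    rbac_group_managed_settings_not_found)
      echo "the group has no managed settings" ;;
    *)
      echo "see the general HTTP errors" ;;
  esac
}

settings_error_hint rbac_group_order_limit_exceeded  # prints: delete another group's settings first
```

With `jq` installed and the response body saved to a hypothetical `response.json`, the argument could come from `jq -r '.error.details.error_code // empty' response.json`.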

## Managed Settings › Configuration

### Get Claude Code Managed Settings Configuration

**GET** `/v1/organizations/claude_code/managed_settings/configuration`

Retrieve the organization's Claude Code managed settings mode and RBAC Group order.

**Accepted credentials:** an organization-level Admin API key with the `read:claude_code_managed_settings` scope.

Every request must include the beta header `anthropic-beta: ce-claude-code-managed-settings-2026-10-06`. A request without it, or from an organization not enabled for this beta, returns `404`. The Claude Code Managed Settings API is in beta and is available to Claude Enterprise organizations only.

#### Headers

- `"anthropic-version": optional string`

  The version of the Claude API you want to use.

  Read more about versioning and our version history [here](https://platform.claude.com/docs/en/api/versioning?sdk=http).

- `"anthropic-beta": array of AnthropicBeta`

  This endpoint is in beta: requests must send `ce-claude-code-managed-settings-2026-10-06` in this header.

  - `string`

  - `"computer-use-2024-10-22"`

  - `"computer-use-2025-01-24"`

  - `"output-128k-2025-02-19"`

  - `"mcp-client-2025-04-04"`

  - `"mcp-client-2025-11-20"`

  - `"dev-full-thinking-2025-05-14"`

  - `"interleaved-thinking-2025-05-14"`

  - `"code-execution-2025-05-22"`

  - `"context-1m-2025-08-07"`

  - `"context-management-2025-06-27"`

  - `"model-context-window-exceeded-2025-08-26"`

  - `"fast-mode-2026-02-01"`

  - `"output-300k-2026-03-24"`

  - `"user-profiles-2026-03-24"`

  - `"user-profiles-2026-08-18"`

  - `"user-profiles-2026-09-04"`

  - `"advisor-tool-2026-03-01"`

  - `"managed-agents-2026-04-01"`

  - `"dreaming-2026-04-21"`

  - `"thinking-token-count-2026-05-13"`

  - `"server-side-fallback-2026-06-01"`

  - `"server-side-fallback-2026-07-01"`

  - `"fallback-credit-2026-06-01"`

  - `"fallback-credit-2026-07-01"`

  - `"agent-memory-2026-07-22"`

  - `"mid-conversation-tool-changes-2026-07-01"`

  - `"compact-2026-01-12"`

  - `"computer-use-2025-11-24"`

  - `"mcp-tunnels-2026-06-22"`

  - `"structured-outputs-2025-11-13"`

  - `"task-budgets-2026-03-13"`

  - `"thinking-display-updates-2026-08-18"`

  - `"mid-conversation-output-config-2026-07-01"`

  - `"thinking-binding-controls-2026-08-01"`

  - `"mid-conversation-system-clear-at-2026-08-21"`

  - `"compact-2026-09-04"`

  - `"inline-tools-2026-09-15"`

  - `"mcp-client-2026-09-15"`

  - `"ce-plugins-2026-09-01"`

  - `"spend-limit-reads-2026-09-26"`

  - `"telemetry-destinations-2026-08-11"`

  - `"webhooks-2026-10-07"`

  - `"admin-user-sign-out-2026-10-08"`

  - `"message-threads-2026-08-12"`

  - `"analytics-usage-cost-2026-08-24"`

  - `"experimental-claude-tag-2026-10-21"`

  - `"admin-ip-allowlist-2026-10-22"`

  - `"ce-claude-code-managed-settings-2026-10-06"`

  - `"ce-connectors-2026-09-16"`

  - `"ce-project-tags-2026-10-09"`

  - `"efs-2026-10-01"`

  - `"google-managed-data-controls-2026-09-01"`

  - `"mcp-client-2026-11-21"`

  - `"platform-efs-attestation-2026-11-05"`

  - `"resumption-2026-10-08"`

  - `"thinking-display-titles-2026-12-01"`

  - `"user-profiles-billing-2026-10-01"`

#### Returns

- `BetaClaudeCodeManagedSettingsConfiguration object`

  - `type: "claude_code_managed_settings_configuration"`

    Always `claude_code_managed_settings_configuration`.

    default: claude_code_managed_settings_configuration

  - `mode: BetaClaudeCodeManagedSettingsMode`

    How the organization serves managed settings. In `organization` mode every member receives the organization settings, which are set in claude.ai. In `rbac_groups` mode each member receives the settings of the first RBAC Group in `rbac_group_order` that they belong to. A member in none of them receives the default settings, or no settings if no default is set.

    - `BetaClaudeCodeManagedSettingsOrganizationMode object`

      - `type: "organization"`

        Always `organization`.

        default: organization

    - `BetaClaudeCodeManagedSettingsRBACGroupsMode object`

      - `type: "rbac_groups"`

        Always `rbac_groups`.

        default: rbac_groups

  - `mode_updated_at: string or null`

    When the mode last changed, in RFC 3339 format, or `null` if it never has.

    format: date-time

  - `rbac_group_order: array of string`

    The ID of every RBAC Group with settings, deleted groups included, highest precedence first.

  - `rbac_group_order_version: string`

    An opaque version identifier for `rbac_group_order` that changes whenever the order does. Send it back along with any new order.
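
The interplay of `mode` and `rbac_group_order` can be modeled locally to predict which settings a member receives. This is a sketch of the rule as described for `mode`, not the service's implementation; the helper `settings_source`, its arguments, and the group IDs are hypothetical.

```bash
# Hypothetical helper: print where a member's settings come from.
# Arguments: MODE, HAS_DEFAULT (yes/no), ORDER, MEMBER_GROUPS.
# ORDER and MEMBER_GROUPS are space-separated lists of group IDs.
settings_source() {
  local mode="$1" has_default="$2" order="$3" member_groups="$4" group
  if [ "$mode" = organization ]; then
    echo organization
    return
  fi
  # Walk the order from highest precedence; the first match wins.
  for group in $order; do
    case " $member_groups " in
      *" $group "*) echo "$group"; return ;;
    esac
  done
  # No listed group matched: fall back to the default, if one is set.
  if [ "$has_default" = yes ]; then echo default; else echo none; fi
}

settings_source rbac_groups yes "rbac_group_a rbac_group_b" "rbac_group_b rbac_group_a"  # prints: rbac_group_a
settings_source rbac_groups no "rbac_group_a" "rbac_group_c"  # prints: none
```

Only the position in `rbac_group_order` decides the result; the order of the member's own groups has no effect.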

#### Example

```bash
curl https://api.anthropic.com/v1/organizations/claude_code/managed_settings/configuration \
    -H 'anthropic-version: 2026-10-21' \
    -H 'anthropic-beta: ce-claude-code-managed-settings-2026-10-06' \
    -H "Authorization: Bearer $ANTHROPIC_API_KEY"
```

##### Response (200)

```json
{
  "mode": {
    "type": "organization"
  },
  "mode_updated_at": "2019-12-27T18:11:19.117Z",
  "rbac_group_order": [
    "rbac_group_012rppKaSVsmTo6NqRDXQXNF"
  ],
  "rbac_group_order_version": "rbac_group_order_version",
  "type": "claude_code_managed_settings_configuration"
}
```

### Update Claude Code Managed Settings Configuration

**POST** `/v1/organizations/claude_code/managed_settings/configuration`

Change the organization's Claude Code managed settings mode, the RBAC Group order, or both, in one atomic write.

To change the order, send `rbac_group_order` with the `rbac_group_order_version` from the configuration read that the change is based on. If the order has changed since that read, the request returns `409`: read the configuration again and retry. To switch modes only if the order has not changed, send the current `rbac_group_order` and `rbac_group_order_version` with the new `mode`.
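
One way to script this read, modify, write cycle is sketched here for moving a group to the top of the order. The helpers `settings_api` and `move_group_first` and the limit of three attempts are assumptions, as are `jq` being installed and the group already having settings.

```bash
CONFIG_URL=https://api.anthropic.com/v1/organizations/claude_code/managed_settings/configuration

# Hypothetical wrapper that adds the headers every request here uses.
settings_api() {
  curl -sS \
    -H 'anthropic-version: 2026-10-21' \
    -H 'anthropic-beta: ce-claude-code-managed-settings-2026-10-06' \
    -H "Authorization: Bearer $ANTHROPIC_API_KEY" \
    "$@"
}

# Hypothetical helper: give one group (assumed to have settings) top precedence.
move_group_first() {
  local group="$1" config body code attempt
  for attempt in 1 2 3; do  # three attempts is an arbitrary choice
    config=$(settings_api --fail "$CONFIG_URL") || return 1
    # Build the new order and send back the version from this same read.
    body=$(printf '%s' "$config" | jq -c --arg g "$group" \
      '{rbac_group_order: ([$g] + (.rbac_group_order - [$g])), rbac_group_order_version}')
    code=$(settings_api -o /dev/null -w '%{http_code}' \
      -H 'Content-Type: application/json' -d "$body" "$CONFIG_URL")
    case "$code" in
      200) return 0 ;;
      409) ;;  # the order changed since the read: read again and retry
      *) echo "update failed with HTTP $code" >&2; return 1 ;;
    esac
  done
  return 1
}
```

Call it as `move_group_first rbac_group_012rppKaSVsmTo6NqRDXQXNF`. Rebuilding the order from a fresh read on each attempt keeps a concurrent change from being overwritten.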

If there are no RBAC Group settings and no default settings, a switch to `rbac_groups` mode copies the organization settings into a new default in the same write, so members keep the settings they had. The copy does not follow later changes to the organization settings. If the organization settings cannot be copied, the request returns `400` and changes nothing. If they cannot be read, are over 1 MiB, or are not valid, set the default settings first to avoid the copy.

After a switch to `rbac_groups` mode, a member in no listed RBAC Group no longer receives the organization settings. That member receives the default settings, or no settings if no default is set.
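
Before switching, it can help to check what a member in no listed group will end up with. A small sketch of that decision, assuming a hypothetical helper `ungrouped_after_switch` and assuming the length of `rbac_group_order` is a fair count of groups with settings:

```bash
# Hypothetical pre-switch check.
# GROUP_COUNT: assumed to be the length of rbac_group_order.
# HAS_DEFAULT: yes if default settings are already set, otherwise no.
ungrouped_after_switch() {
  local group_count="$1" has_default="$2"
  if [ "$has_default" = yes ]; then
    echo "existing default settings"
  elif [ "$group_count" -eq 0 ]; then
    # The only case in which the switch copies the organization settings.
    echo "new default copied from the organization settings"
  else
    echo "no settings"
  fi
}

ungrouped_after_switch 2 no  # prints: no settings
```

The `no settings` result is the one to watch for: setting the default settings before the switch avoids it.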

**Accepted credentials:** an organization-level Admin API key with the `write:claude_code_managed_settings` scope.

Every request must include the beta header `anthropic-beta: ce-claude-code-managed-settings-2026-10-06`. A request without it, or from an organization not enabled for this beta, returns `404`. The Claude Code Managed Settings API is in beta and is available to Claude Enterprise organizations only.

A write that returns `503` may still have been applied. Retrying it is safe.
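
A simple retry loop could look like the following sketch. The helper `post_configuration`, the four attempts, and the linear backoff are illustrative choices, not values the API prescribes.

```bash
# Hypothetical helper: POST a JSON body, retrying only on 503.
# Saves the response body to OUT_FILE and prints the final HTTP status.
post_configuration() {
  local body="$1" out_file="$2" code attempt
  for attempt in 1 2 3 4; do  # assumed retry budget
    code=$(curl -sS -o "$out_file" -w '%{http_code}' \
      -H 'Content-Type: application/json' \
      -H 'anthropic-version: 2026-10-21' \
      -H 'anthropic-beta: ce-claude-code-managed-settings-2026-10-06' \
      -H "Authorization: Bearer $ANTHROPIC_API_KEY" \
      -d "$body" \
      https://api.anthropic.com/v1/organizations/claude_code/managed_settings/configuration)
    [ "$code" = 503 ] || break
    sleep "$attempt"  # wait a little longer after each 503
  done
  echo "$code"
}
```

For example, `post_configuration '{"mode": {"type": "rbac_groups"}}' response.json` switches the mode and leaves the last response in the hypothetical `response.json`.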

#### Headers

- `"anthropic-version": optional string`

  The version of the Claude API you want to use.

  Read more about versioning and our version history [here](https://platform.claude.com/docs/en/api/versioning?sdk=http).

- `"anthropic-beta": array of AnthropicBeta`

  This endpoint is in beta: requests must send `ce-claude-code-managed-settings-2026-10-06` in this header.

  - `string`

  - `"computer-use-2024-10-22"`

  - `"computer-use-2025-01-24"`

  - `"output-128k-2025-02-19"`

  - `"mcp-client-2025-04-04"`

  - `"mcp-client-2025-11-20"`

  - `"dev-full-thinking-2025-05-14"`

  - `"interleaved-thinking-2025-05-14"`

  - `"code-execution-2025-05-22"`

  - `"context-1m-2025-08-07"`

  - `"context-management-2025-06-27"`

  - `"model-context-window-exceeded-2025-08-26"`

  - `"fast-mode-2026-02-01"`

  - `"output-300k-2026-03-24"`

  - `"user-profiles-2026-03-24"`

  - `"user-profiles-2026-08-18"`

  - `"user-profiles-2026-09-04"`

  - `"advisor-tool-2026-03-01"`

  - `"managed-agents-2026-04-01"`

  - `"dreaming-2026-04-21"`

  - `"thinking-token-count-2026-05-13"`

  - `"server-side-fallback-2026-06-01"`

  - `"server-side-fallback-2026-07-01"`

  - `"fallback-credit-2026-06-01"`

  - `"fallback-credit-2026-07-01"`

  - `"agent-memory-2026-07-22"`

  - `"mid-conversation-tool-changes-2026-07-01"`

  - `"compact-2026-01-12"`

  - `"computer-use-2025-11-24"`

  - `"mcp-tunnels-2026-06-22"`

  - `"structured-outputs-2025-11-13"`

  - `"task-budgets-2026-03-13"`

  - `"thinking-display-updates-2026-08-18"`

  - `"mid-conversation-output-config-2026-07-01"`

  - `"thinking-binding-controls-2026-08-01"`

  - `"mid-conversation-system-clear-at-2026-08-21"`

  - `"compact-2026-09-04"`

  - `"inline-tools-2026-09-15"`

  - `"mcp-client-2026-09-15"`

  - `"ce-plugins-2026-09-01"`

  - `"spend-limit-reads-2026-09-26"`

  - `"telemetry-destinations-2026-08-11"`

  - `"webhooks-2026-10-07"`

  - `"admin-user-sign-out-2026-10-08"`

  - `"message-threads-2026-08-12"`

  - `"analytics-usage-cost-2026-08-24"`

  - `"experimental-claude-tag-2026-10-21"`

  - `"admin-ip-allowlist-2026-10-22"`

  - `"ce-claude-code-managed-settings-2026-10-06"`

  - `"ce-connectors-2026-09-16"`

  - `"ce-project-tags-2026-10-09"`

  - `"efs-2026-10-01"`

  - `"google-managed-data-controls-2026-09-01"`

  - `"mcp-client-2026-11-21"`

  - `"platform-efs-attestation-2026-11-05"`

  - `"resumption-2026-10-08"`

  - `"thinking-display-titles-2026-12-01"`

  - `"user-profiles-billing-2026-10-01"`

#### Body parameters

- `mode: optional BetaClaudeCodeManagedSettingsModeParam`

  The new mode, as an object such as `{"type": "rbac_groups"}`.

  - `BetaClaudeCodeManagedSettingsOrganizationModeParam object`

    - `type: "organization"`

  - `BetaClaudeCodeManagedSettingsRBACGroupsModeParam object`

    - `type: "rbac_groups"`

- `rbac_group_order: optional array of string`

  Every RBAC Group that has settings, each listed once, in the new order, highest precedence first. Requires `rbac_group_order_version`.

- `rbac_group_order_version: optional string`

  The `rbac_group_order_version` from the read this change is based on. Requires `rbac_group_order`.
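
Sending all three parameters together switches the mode only if the order has not changed. A minimal sketch of building that body from a configuration read, assuming `jq` is installed; the helper `guarded_mode_body` and the file names are hypothetical.

```bash
# Hypothetical helper: read a configuration object on stdin and print a body
# that sets the mode while sending back the current order and its version.
guarded_mode_body() {
  jq -c --arg mode "$1" \
    '{mode: {type: $mode}, rbac_group_order, rbac_group_order_version}'
}

# Usage with hypothetical files:
#   guarded_mode_body rbac_groups < configuration.json > body.json
```

The resulting `body.json` can then be sent with `-d @body.json`; a `409` means the order changed after the read.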

#### Returns

- `BetaClaudeCodeManagedSettingsConfiguration object`

  - `type: "claude_code_managed_settings_configuration"`

    Always `claude_code_managed_settings_configuration`.

    default: claude_code_managed_settings_configuration

  - `mode: BetaClaudeCodeManagedSettingsMode`

    How the organization serves managed settings. In `organization` mode every member receives the organization settings, which are set in claude.ai. In `rbac_groups` mode each member receives the settings of the first RBAC Group in `rbac_group_order` that they belong to. A member in none of them receives the default settings, or no settings if no default is set.

    - `BetaClaudeCodeManagedSettingsOrganizationMode object`

      - `type: "organization"`

        Always `organization`.

        default: organization

    - `BetaClaudeCodeManagedSettingsRBACGroupsMode object`

      - `type: "rbac_groups"`

        Always `rbac_groups`.

        default: rbac_groups

  - `mode_updated_at: string or null`

    When the mode last changed, in RFC 3339 format, or `null` if it never has.

    format: date-time

  - `rbac_group_order: array of string`

    The ID of every RBAC Group with settings, deleted groups included, highest precedence first.

  - `rbac_group_order_version: string`

    An opaque version identifier for `rbac_group_order` that changes whenever the order does. Send it back along with any new order.

#### Errors

Any method can also return the general [HTTP errors](https://platform.claude.com/docs/en/api/errors?sdk=http).

Each code below is the value of `error.details.error_code` in the response body.

- `cmek_key_disabled` (HTTP status 400)

  The workspace's customer-managed encryption key is disabled or revoked. Re-enable the key, then retry.

- `request_body_timeout` (HTTP status 400)

  The request body did not finish arriving in time, so nothing was done. Send a smaller body, or send it over a faster connection.

- `settings_document_limit_exceeded` (HTTP status 400)

  The organization has reached its limit of settings documents, including unused ones. An owner can remove unused documents in claude.ai. Deleting a group's settings or clearing the default settings also frees a document if nothing else uses it. None of these options works once the organization has also reached its settings history limit.

- `settings_history_limit_exceeded` (HTTP status 400)

  The organization has reached its settings history limit, a cap on stored versions of its settings documents. Nothing in the API or claude.ai lowers the count, so contact support. Creating or deleting group settings, creating or clearing the default settings, and reordering are refused. Changing the mode still works, unless it would copy the organization settings into a new default.

- `sandbox_egress_restricted` (HTTP status 403)

  The request came from a Claude sandbox with restricted network access, which is not allowed to make this request. Send it from outside the sandbox, or from a sandbox with unrestricted network access.

#### Example

```bash
curl https://api.anthropic.com/v1/organizations/claude_code/managed_settings/configuration \
    -H 'Content-Type: application/json' \
    -H 'anthropic-version: 2026-10-21' \
    -H 'anthropic-beta: ce-claude-code-managed-settings-2026-10-06' \
    -H "Authorization: Bearer $ANTHROPIC_API_KEY" \
    -d '{}'
```

##### Response (200)

```json
{
  "mode": {
    "type": "organization"
  },
  "mode_updated_at": "2019-12-27T18:11:19.117Z",
  "rbac_group_order": [
    "rbac_group_012rppKaSVsmTo6NqRDXQXNF"
  ],
  "rbac_group_order_version": "rbac_group_order_version",
  "type": "claude_code_managed_settings_configuration"
}
```

## Managed Settings › RBAC Groups

### List RBAC Group Claude Code Managed Settings

**GET** `/v1/organizations/claude_code/managed_settings/rbac_groups`

List the RBAC Groups that have Claude Code managed settings, highest precedence first.

Each entry gives the group's status and timestamps, not its settings. The list includes deleted groups that still have settings, and leaves out the default settings. If the order changes between pages, the request returns `409`: list again from the first page.
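
Paging through the full list with a restart on `409` might look like this sketch. It assumes `jq` is installed and that a `null` `next_page` marks the last page; the helper `list_group_ids` and the cap of three restarts are illustrative.

```bash
# Hypothetical helper: print every listed group ID, highest precedence first.
list_group_ids() {
  local page="" ids="" restarts=0 tmp code id
  tmp=$(mktemp)
  while :; do
    # -G sends the --data-urlencode values as query parameters.
    code=$(curl -sS -G -o "$tmp" -w '%{http_code}' \
      -H 'anthropic-version: 2026-10-21' \
      -H 'anthropic-beta: ce-claude-code-managed-settings-2026-10-06' \
      -H "Authorization: Bearer $ANTHROPIC_API_KEY" \
      --data-urlencode 'limit=100' \
      ${page:+--data-urlencode "page=$page"} \
      https://api.anthropic.com/v1/organizations/claude_code/managed_settings/rbac_groups)
    if [ "$code" = 409 ] && [ "$restarts" -lt 3 ]; then
      # The order changed between pages: discard results and start over.
      restarts=$((restarts + 1))
      page=""
      ids=""
      continue
    fi
    if [ "$code" != 200 ]; then
      rm -f "$tmp"
      echo "list failed with HTTP $code" >&2
      return 1
    fi
    ids="$ids $(jq -r '.data[].rbac_group_id' "$tmp")"
    # Assumption: a null next_page means there are no more pages.
    page=$(jq -r '.next_page // empty' "$tmp")
    [ -n "$page" ] || break
  done
  rm -f "$tmp"
  for id in $ids; do echo "$id"; done
}
```

The IDs are printed only after the last page arrives, so a restart never mixes entries from two different orders.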

**Accepted credentials:** an organization-level Admin API key with the `read:claude_code_managed_settings` scope.

Every request must include the beta header `anthropic-beta: ce-claude-code-managed-settings-2026-10-06`. A request without it, or from an organization not enabled for this beta, returns `404`. The Claude Code Managed Settings API is in beta and is available to Claude Enterprise organizations only.

#### Query parameters

- `limit: optional number`

  Number of items to return per page.

  Defaults to `20`. Ranges from `1` to `100`.

  minimum: 1, maximum: 100

- `page: optional string`

  The `next_page` token from the previous response. Omit it to request the first page.

#### Headers

- `"anthropic-version": optional string`

  The version of the Claude API you want to use.

  Read more about versioning and our version history [here](https://platform.claude.com/docs/en/api/versioning?sdk=http).

- `"anthropic-beta": array of AnthropicBeta`

  This endpoint is in beta: requests must send `ce-claude-code-managed-settings-2026-10-06` in this header.

  - `string`

  - `"computer-use-2024-10-22"`

  - `"computer-use-2025-01-24"`

  - `"output-128k-2025-02-19"`

  - `"mcp-client-2025-04-04"`

  - `"mcp-client-2025-11-20"`

  - `"dev-full-thinking-2025-05-14"`

  - `"interleaved-thinking-2025-05-14"`

  - `"code-execution-2025-05-22"`

  - `"context-1m-2025-08-07"`

  - `"context-management-2025-06-27"`

  - `"model-context-window-exceeded-2025-08-26"`

  - `"fast-mode-2026-02-01"`

  - `"output-300k-2026-03-24"`

  - `"user-profiles-2026-03-24"`

  - `"user-profiles-2026-08-18"`

  - `"user-profiles-2026-09-04"`

  - `"advisor-tool-2026-03-01"`

  - `"managed-agents-2026-04-01"`

  - `"dreaming-2026-04-21"`

  - `"thinking-token-count-2026-05-13"`

  - `"server-side-fallback-2026-06-01"`

  - `"server-side-fallback-2026-07-01"`

  - `"fallback-credit-2026-06-01"`

  - `"fallback-credit-2026-07-01"`

  - `"agent-memory-2026-07-22"`

  - `"mid-conversation-tool-changes-2026-07-01"`

  - `"compact-2026-01-12"`

  - `"computer-use-2025-11-24"`

  - `"mcp-tunnels-2026-06-22"`

  - `"structured-outputs-2025-11-13"`

  - `"task-budgets-2026-03-13"`

  - `"thinking-display-updates-2026-08-18"`

  - `"mid-conversation-output-config-2026-07-01"`

  - `"thinking-binding-controls-2026-08-01"`

  - `"mid-conversation-system-clear-at-2026-08-21"`

  - `"compact-2026-09-04"`

  - `"inline-tools-2026-09-15"`

  - `"mcp-client-2026-09-15"`

  - `"ce-plugins-2026-09-01"`

  - `"spend-limit-reads-2026-09-26"`

  - `"telemetry-destinations-2026-08-11"`

  - `"webhooks-2026-10-07"`

  - `"admin-user-sign-out-2026-10-08"`

  - `"message-threads-2026-08-12"`

  - `"analytics-usage-cost-2026-08-24"`

  - `"experimental-claude-tag-2026-10-21"`

  - `"admin-ip-allowlist-2026-10-22"`

  - `"ce-claude-code-managed-settings-2026-10-06"`

  - `"ce-connectors-2026-09-16"`

  - `"ce-project-tags-2026-10-09"`

  - `"efs-2026-10-01"`

  - `"google-managed-data-controls-2026-09-01"`

  - `"mcp-client-2026-11-21"`

  - `"platform-efs-attestation-2026-11-05"`

  - `"resumption-2026-10-08"`

  - `"thinking-display-titles-2026-12-01"`

  - `"user-profiles-billing-2026-10-01"`

#### Returns

- `data: array of BetaClaudeCodeRBACGroupManagedSettingsSummary`

  The RBAC Groups with settings on this page, highest precedence first.

  - `type: "claude_code_rbac_group_managed_settings_summary"`

    Always `claude_code_rbac_group_managed_settings_summary`.

    default: claude_code_rbac_group_managed_settings_summary

  - `created_at: string`

    When the settings document this group uses was first stored, in RFC 3339 format. This can be earlier than when the group got its settings, and it changes if the group gets a different document.

    format: date-time

  - `rbac_group_id: string`

    The RBAC Group's ID, prefixed `rbac_group_`.

  - `rbac_group_status: BetaClaudeCodeRBACGroupStatus`

    Whether the group is still one of the organization's RBAC Groups. Its `type` is `active` if it is, `deleted` if it is not, and `unknown` if that cannot be checked right now. A deleted group's settings stay in `rbac_group_order` but match no member.

    - `BetaClaudeCodeRBACGroupStatusActive object`

      - `type: "active"`

        Always `active`.

        default: active

    - `BetaClaudeCodeRBACGroupStatusDeleted object`

      - `type: "deleted"`

        Always `deleted`.

        default: deleted

    - `BetaClaudeCodeRBACGroupStatusUnknown object`

      - `type: "unknown"`

        Always `unknown`.

        default: unknown

  - `updated_at: string`

    When this group's settings or its position in the order last changed, in RFC 3339 format. Its position changes whenever the number of groups ahead of it changes.

    format: date-time

- `next_page: string or null`

  Token to pass as `page` in the next request to retrieve the next page of data.

#### Example

```bash
curl https://api.anthropic.com/v1/organizations/claude_code/managed_settings/rbac_groups \
    -H 'anthropic-version: 2026-10-21' \
    -H 'anthropic-beta: ce-claude-code-managed-settings-2026-10-06' \
    -H "Authorization: Bearer $ANTHROPIC_API_KEY"
```

##### Response (200)

```json
{
  "data": [
    {
      "created_at": "2019-12-27T18:11:19.117Z",
      "rbac_group_id": "rbac_group_012rppKaSVsmTo6NqRDXQXNF",
      "rbac_group_status": {
        "type": "active"
      },
      "type": "claude_code_rbac_group_managed_settings_summary",
      "updated_at": "2019-12-27T18:11:19.117Z"
    }
  ],
  "next_page": "next_page"
}
```

### Get RBAC Group Claude Code Managed Settings

**GET** `/v1/organizations/claude_code/managed_settings/rbac_groups/{rbac_group_id}`

Retrieve an RBAC Group's Claude Code managed settings.

**Accepted credentials:** an organization-level Admin API key with the `read:claude_code_managed_settings` scope.

Every request must include the beta header `anthropic-beta: ce-claude-code-managed-settings-2026-10-06`. A request without it, or from an organization not enabled for this beta, returns `404`. The Claude Code Managed Settings API is in beta and is available to Claude Enterprise organizations only.

#### Path parameters

- `rbac_group_id: string`

  The RBAC Group's ID, prefixed `rbac_group_`.

#### Headers

- `"anthropic-version": optional string`

  The version of the Claude API you want to use.

  Read more about versioning and our version history [here](https://platform.claude.com/docs/en/api/versioning?sdk=http).

- `"anthropic-beta": array of AnthropicBeta`

  This endpoint is in beta: requests must send `ce-claude-code-managed-settings-2026-10-06` in this header.

  - `string`

  - `"computer-use-2024-10-22"`

  - `"computer-use-2025-01-24"`

  - `"output-128k-2025-02-19"`

  - `"mcp-client-2025-04-04"`

  - `"mcp-client-2025-11-20"`

  - `"dev-full-thinking-2025-05-14"`

  - `"interleaved-thinking-2025-05-14"`

  - `"code-execution-2025-05-22"`

  - `"context-1m-2025-08-07"`

  - `"context-management-2025-06-27"`

  - `"model-context-window-exceeded-2025-08-26"`

  - `"fast-mode-2026-02-01"`

  - `"output-300k-2026-03-24"`

  - `"user-profiles-2026-03-24"`

  - `"user-profiles-2026-08-18"`

  - `"user-profiles-2026-09-04"`

  - `"advisor-tool-2026-03-01"`

  - `"managed-agents-2026-04-01"`

  - `"dreaming-2026-04-21"`

  - `"thinking-token-count-2026-05-13"`

  - `"server-side-fallback-2026-06-01"`

  - `"server-side-fallback-2026-07-01"`

  - `"fallback-credit-2026-06-01"`

  - `"fallback-credit-2026-07-01"`

  - `"agent-memory-2026-07-22"`

  - `"mid-conversation-tool-changes-2026-07-01"`

  - `"compact-2026-01-12"`

  - `"computer-use-2025-11-24"`

  - `"mcp-tunnels-2026-06-22"`

  - `"structured-outputs-2025-11-13"`

  - `"task-budgets-2026-03-13"`

  - `"thinking-display-updates-2026-08-18"`

  - `"mid-conversation-output-config-2026-07-01"`

  - `"thinking-binding-controls-2026-08-01"`

  - `"mid-conversation-system-clear-at-2026-08-21"`

  - `"compact-2026-09-04"`

  - `"inline-tools-2026-09-15"`

  - `"mcp-client-2026-09-15"`

  - `"ce-plugins-2026-09-01"`

  - `"spend-limit-reads-2026-09-26"`

  - `"telemetry-destinations-2026-08-11"`

  - `"webhooks-2026-10-07"`

  - `"admin-user-sign-out-2026-10-08"`

  - `"message-threads-2026-08-12"`

  - `"analytics-usage-cost-2026-08-24"`

  - `"experimental-claude-tag-2026-10-21"`

  - `"admin-ip-allowlist-2026-10-22"`

  - `"ce-claude-code-managed-settings-2026-10-06"`

  - `"ce-connectors-2026-09-16"`

  - `"ce-project-tags-2026-10-09"`

  - `"efs-2026-10-01"`

  - `"google-managed-data-controls-2026-09-01"`

  - `"mcp-client-2026-11-21"`

  - `"platform-efs-attestation-2026-11-05"`

  - `"resumption-2026-10-08"`

  - `"thinking-display-titles-2026-12-01"`

  - `"user-profiles-billing-2026-10-01"`

#### Returns

- `BetaClaudeCodeRBACGroupManagedSettings object`

  - `type: "claude_code_rbac_group_managed_settings"`

    Always `claude_code_rbac_group_managed_settings`.

    default: claude_code_rbac_group_managed_settings

  - `created_at: string`

    When the settings document this group uses was first stored, in RFC 3339 format. This can be earlier than when the group got its settings, and it changes if the group gets a different document.

    format: date-time

  - `rbac_group_id: string`

    The RBAC Group's ID, prefixed `rbac_group_`.

  - `rbac_group_status: BetaClaudeCodeRBACGroupStatus`

    Whether the group is still one of the organization's RBAC Groups. Its `type` is `active` if it is, `deleted` if it is not, and `unknown` if that cannot be checked right now. A deleted group's settings stay in `rbac_group_order` but match no member.

    - `BetaClaudeCodeRBACGroupStatusActive object`

      - `type: "active"`

        Always `active`.

        default: active

    - `BetaClaudeCodeRBACGroupStatusDeleted object`

      - `type: "deleted"`

        Always `deleted`.

        default: deleted

    - `BetaClaudeCodeRBACGroupStatusUnknown object`

      - `type: "unknown"`

        Always `unknown`.

        default: unknown

  - `settings: map[unknown] or null`

    The group's settings document, or `null` if it can no longer be read. Replacing the document makes the settings readable again.

  - `updated_at: string`

    When this group's settings or its position in the order last changed, in RFC 3339 format. Its position changes whenever the number of groups ahead of it changes.

    format: date-time

#### Errors

Any method can also return the general [HTTP errors](https://platform.claude.com/docs/en/api/errors?sdk=http).

Each code below is the value of `error.details.error_code` in the response body.

- `cmek_feature_unsupported` (HTTP status 400)

  This stored settings document currently cannot be read or replaced. Contact support, or, if you no longer need these settings, delete the group's settings or clear the default.

- `cmek_key_disabled` (HTTP status 400)

  The workspace's customer-managed encryption key is disabled or revoked. Re-enable the key, then retry.

- `rbac_group_managed_settings_not_found` (HTTP status 404)

  This RBAC Group has no Claude Code managed settings.
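
A `404` here can mean either that the group has no settings or that the beta is not available to the request, and a `200` can still carry `null` settings. The sketch below tells these cases apart, assuming `jq` is installed; the helper `group_settings_state` and the words it prints are hypothetical.

```bash
# Hypothetical helper: print readable, unreadable, not_set, or "error <status>".
group_settings_state() {
  local group="$1" tmp code
  tmp=$(mktemp)
  code=$(curl -sS -o "$tmp" -w '%{http_code}' \
    -H 'anthropic-version: 2026-10-21' \
    -H 'anthropic-beta: ce-claude-code-managed-settings-2026-10-06' \
    -H "Authorization: Bearer $ANTHROPIC_API_KEY" \
    "https://api.anthropic.com/v1/organizations/claude_code/managed_settings/rbac_groups/$group")
  if [ "$code" = 200 ]; then
    # settings is null when the stored document can no longer be read.
    jq -r 'if .settings == null then "unreadable" else "readable" end' "$tmp"
  elif [ "$(jq -r '.error.details.error_code // empty' "$tmp")" = rbac_group_managed_settings_not_found ]; then
    echo not_set
  else
    # Includes a 404 caused by a missing beta header or beta access.
    echo "error $code"
  fi
  rm -f "$tmp"
}
```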

#### Example

```bash
curl "https://api.anthropic.com/v1/organizations/claude_code/managed_settings/rbac_groups/$RBAC_GROUP_ID" \
    -H 'anthropic-version: 2026-10-21' \
    -H 'anthropic-beta: ce-claude-code-managed-settings-2026-10-06' \
    -H "Authorization: Bearer $ANTHROPIC_API_KEY"
```

##### Response (200)

```json
{
  "created_at": "2019-12-27T18:11:19.117Z",
  "rbac_group_id": "rbac_group_012rppKaSVsmTo6NqRDXQXNF",
  "rbac_group_status": {
    "type": "active"
  },
  "settings": {
    "foo": "bar"
  },
  "type": "claude_code_rbac_group_managed_settings",
  "updated_at": "2019-12-27T18:11:19.117Z"
}
```

### Set RBAC Group Claude Code Managed Settings

**POST** `/v1/organizations/claude_code/managed_settings/rbac_groups/{rbac_group_id}`

Create or replace an RBAC Group's Claude Code managed settings.

A group receiving settings for the first time joins the end of `rbac_group_order`; a group whose settings are replaced keeps its place. Until the group is moved up, members who also belong to an earlier group keep the earlier group's settings.

In `organization` mode, a write changes no member's settings until the organization switches to `rbac_groups` mode. Once any group has settings, that switch no longer copies the organization settings into default settings. Members who belong to no RBAC Group in `rbac_group_order` then receive no settings unless you set the default settings before the switch.

Get the group's ID from the RBAC Groups API. A single key can hold both the `read:rbac_groups` and `write:claude_code_managed_settings` scopes.

**Accepted credentials:** an organization-level Admin API key with the `write:claude_code_managed_settings` scope.

Every request must include the beta header `anthropic-beta: ce-claude-code-managed-settings-2026-10-06`. A request without it, or from an organization not enabled for this beta, returns `404`. The Claude Code Managed Settings API is in beta and is available to Claude Enterprise organizations only.

A write that returns `503` may still have been applied. Retrying it is safe.
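
When the settings document lives in a local file, it needs to be wrapped in the `settings` body parameter before upload. A minimal sketch, assuming `jq` is installed; the helper `set_group_settings` and the file name are hypothetical.

```bash
# Hypothetical helper: upload FILE as the whole settings document for GROUP.
set_group_settings() {
  local group="$1" file="$2"
  # Wrap the document as {"settings": ...} and stream it to curl on stdin.
  jq -c '{settings: .}' "$file" | curl -sS --fail \
    -H 'Content-Type: application/json' \
    -H 'anthropic-version: 2026-10-21' \
    -H 'anthropic-beta: ce-claude-code-managed-settings-2026-10-06' \
    -H "Authorization: Bearer $ANTHROPIC_API_KEY" \
    --data-binary @- \
    "https://api.anthropic.com/v1/organizations/claude_code/managed_settings/rbac_groups/$group"
}

# Usage with a hypothetical file:
#   set_group_settings "$RBAC_GROUP_ID" group-settings.json
```

Streaming the body on stdin avoids passing a large document as a command-line argument.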

#### Path parameters

- `rbac_group_id: string`

  The RBAC Group's ID, prefixed `rbac_group_`.

#### Headers

- `"anthropic-version": optional string`

  The version of the Claude API you want to use.

  Read more about versioning and our version history [here](https://platform.claude.com/docs/en/api/versioning?sdk=http).

- `"anthropic-beta": array of AnthropicBeta`

  This endpoint is in beta: requests must send `ce-claude-code-managed-settings-2026-10-06` in this header.

  - `string`

  - `"computer-use-2024-10-22"`

  - `"computer-use-2025-01-24"`

  - `"output-128k-2025-02-19"`

  - `"mcp-client-2025-04-04"`

  - `"mcp-client-2025-11-20"`

  - `"dev-full-thinking-2025-05-14"`

  - `"interleaved-thinking-2025-05-14"`

  - `"code-execution-2025-05-22"`

  - `"context-1m-2025-08-07"`

  - `"context-management-2025-06-27"`

  - `"model-context-window-exceeded-2025-08-26"`

  - `"fast-mode-2026-02-01"`

  - `"output-300k-2026-03-24"`

  - `"user-profiles-2026-03-24"`

  - `"user-profiles-2026-08-18"`

  - `"user-profiles-2026-09-04"`

  - `"advisor-tool-2026-03-01"`

  - `"managed-agents-2026-04-01"`

  - `"dreaming-2026-04-21"`

  - `"thinking-token-count-2026-05-13"`

  - `"server-side-fallback-2026-06-01"`

  - `"server-side-fallback-2026-07-01"`

  - `"fallback-credit-2026-06-01"`

  - `"fallback-credit-2026-07-01"`

  - `"agent-memory-2026-07-22"`

  - `"mid-conversation-tool-changes-2026-07-01"`

  - `"compact-2026-01-12"`

  - `"computer-use-2025-11-24"`

  - `"mcp-tunnels-2026-06-22"`

  - `"structured-outputs-2025-11-13"`

  - `"task-budgets-2026-03-13"`

  - `"thinking-display-updates-2026-08-18"`

  - `"mid-conversation-output-config-2026-07-01"`

  - `"thinking-binding-controls-2026-08-01"`

  - `"mid-conversation-system-clear-at-2026-08-21"`

  - `"compact-2026-09-04"`

  - `"inline-tools-2026-09-15"`

  - `"mcp-client-2026-09-15"`

  - `"ce-plugins-2026-09-01"`

  - `"spend-limit-reads-2026-09-26"`

  - `"telemetry-destinations-2026-08-11"`

  - `"webhooks-2026-10-07"`

  - `"admin-user-sign-out-2026-10-08"`

  - `"message-threads-2026-08-12"`

  - `"analytics-usage-cost-2026-08-24"`

  - `"experimental-claude-tag-2026-10-21"`

  - `"admin-ip-allowlist-2026-10-22"`

  - `"ce-claude-code-managed-settings-2026-10-06"`

  - `"ce-connectors-2026-09-16"`

  - `"ce-project-tags-2026-10-09"`

  - `"efs-2026-10-01"`

  - `"google-managed-data-controls-2026-09-01"`

  - `"mcp-client-2026-11-21"`

  - `"platform-efs-attestation-2026-11-05"`

  - `"resumption-2026-10-08"`

  - `"thinking-display-titles-2026-12-01"`

  - `"user-profiles-billing-2026-10-01"`

#### Body parameters

- `settings: map[unknown]`

  The whole settings document, a JSON object of Claude Code managed settings. It replaces any stored document. It can be at most 1 MiB, measured as compact JSON with non-ASCII characters written as Unicode escapes.
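
The size of a file on disk can differ from the measured size, because whitespace is dropped and each non-ASCII character becomes an escape sequence. The sketch below approximates the measurement with `jq`. The helper names are hypothetical, and it assumes that the file holds only the `settings` object and that `jq`'s compact ASCII output is close to the server's encoding.

```bash
# Hypothetical helper: prints the size in bytes of a settings file as compact, ASCII-escaped JSON.
# Assumption: the file holds only the settings object, not the whole request body.
settings_size() {
  local compact
  # -a escapes non-ASCII characters and -c removes insignificant whitespace.
  compact=$(jq -ac 'if type == "object" then . else error("not a JSON object") end' "$1") || return 1
  # The output is pure ASCII, so its character count equals its byte count.
  echo "${#compact}"
}

# Hypothetical helper: succeeds when the file is a JSON object of at most 1 MiB (1048576 bytes).
settings_within_limit() {
  local size
  size=$(settings_size "$1") || return 1
  [ "$size" -le 1048576 ]
}

# Usage: settings_within_limit settings.json || echo 'settings are too large or invalid' >&2
```

Treat a result near the limit as approximate, since two JSON encoders can format the same numbers differently.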

#### Returns

- `BetaClaudeCodeRBACGroupManagedSettings object`

  - `type: "claude_code_rbac_group_managed_settings"`

    Always `claude_code_rbac_group_managed_settings`.

    default: claude_code_rbac_group_managed_settings

  - `created_at: string`

    When the settings document this group uses was first stored, in RFC 3339 format. This can be earlier than when the group received its settings, and it changes if the group is given a different document.

    format: date-time

  - `rbac_group_id: string`

    The RBAC Group's ID, prefixed `rbac_group_`.

  - `rbac_group_status: BetaClaudeCodeRBACGroupStatus`

    Whether the group is still one of the organization's RBAC Groups. Its `type` is `active` if it is, `deleted` if it is not, and `unknown` if that cannot be checked right now. A deleted group's settings stay in `rbac_group_order` but match no member.

    - `BetaClaudeCodeRBACGroupStatusActive object`

      - `type: "active"`

        Always `active`.

        default: active

    - `BetaClaudeCodeRBACGroupStatusDeleted object`

      - `type: "deleted"`

        Always `deleted`.

        default: deleted

    - `BetaClaudeCodeRBACGroupStatusUnknown object`

      - `type: "unknown"`

        Always `unknown`.

        default: unknown

  - `settings: map[unknown] or null`

    The group's settings document, or `null` if it can no longer be read. Replacing the document fixes this.

  - `updated_at: string`

    When this group's settings or its position in the order last changed, in RFC 3339 format. Its position changes whenever the number of groups ahead of it changes.

    format: date-time
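
The group's status and the readability of its document are reported in separate fields, so a caller may want to check both. Here is a minimal sketch using `jq`; the `describe_group_settings` helper and its messages are hypothetical.

```bash
# Hypothetical helper: reads a response object on stdin and prints a one-line summary.
describe_group_settings() {
  jq -r '
    (if .rbac_group_status.type == "active" then "active"
     elif .rbac_group_status.type == "deleted" then "deleted (matches no member)"
     else "status unknown" end) as $status
    # A null settings field means the stored document can no longer be read.
    | (if .settings == null then "settings unreadable" else "settings readable" end) as $doc
    | "\(.rbac_group_id): \($status), \($doc)"
  '
}

# Usage: describe_group_settings < response.json
```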

#### Errors

Any method can also return the general [HTTP errors](https://platform.claude.com/docs/en/api/errors?sdk=http).

Each code below is the value of `error.details.error_code` in the response body.

- `cmek_feature_unsupported` (HTTP status 400)

  This stored settings document currently cannot be read or replaced. Contact support, or, if you no longer need these settings, delete the group's settings or clear the default.

- `cmek_key_disabled` (HTTP status 400)

  The workspace's customer-managed encryption key is disabled or revoked. Re-enable the key, then retry.

- `rbac_group_order_limit_exceeded` (HTTP status 400)

  The RBAC Group order already holds the maximum number of groups allowed. Delete another group's settings first.

- `request_body_timeout` (HTTP status 400)

  The request body did not finish arriving in time, so nothing was done. Send a smaller body, or send it over a faster connection.

- `settings_document_limit_exceeded` (HTTP status 400)

  The organization has reached its limit of settings documents, counting unused ones. An owner can remove unused documents in claude.ai. Deleting a group's settings or clearing the default settings also frees a document, if nothing else uses it. None of these works once the organization has also reached its settings history limit.

- `settings_history_limit_exceeded` (HTTP status 400)

  The organization has reached its settings history limit, a cap on stored versions of its settings documents. Nothing in the API or claude.ai lowers the count, so contact support. Creating or deleting group settings, creating or clearing the default settings, and reordering are refused. Changing the mode still works, unless it would copy the organization settings into a new default.

- `sandbox_egress_restricted` (HTTP status 403)

  The request came from a Claude sandbox with restricted network access, and such a sandbox is not allowed to make this request. Send it from outside the sandbox, or from a sandbox with unrestricted network access.

- `rbac_group_not_found` (HTTP status 404)

  The RBAC Group is not one of the organization's groups.
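
Several of these errors share HTTP status 400, so `error.details.error_code` is the field to branch on. The sketch below extracts the code with `jq` and maps it to the remedy listed above; the `error_code` and `next_step` helpers and their wording are hypothetical.

```bash
# Hypothetical helper: reads an error body on stdin and prints its code, or nothing if it has none.
error_code() {
  jq -r '.error.details.error_code // empty'
}

# Hypothetical helper: prints a suggested next step for an error code.
next_step() {
  case $1 in
    cmek_feature_unsupported) echo "Contact support, or delete the settings if you no longer need them." ;;
    cmek_key_disabled) echo "Re-enable the encryption key, then retry." ;;
    rbac_group_order_limit_exceeded) echo "Delete another group's settings first." ;;
    request_body_timeout) echo "Send a smaller body or use a faster connection." ;;
    settings_document_limit_exceeded) echo "Free a settings document, then retry." ;;
    settings_history_limit_exceeded) echo "Contact support." ;;
    sandbox_egress_restricted) echo "Send the request from outside the restricted sandbox." ;;
    rbac_group_not_found) echo "Check the RBAC Group ID." ;;
    # General HTTP errors and unlisted codes fall through to here.
    *) echo "Check the HTTP status and error message." ;;
  esac
}

# Usage: next_step "$(error_code < error.json)"
```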

#### Example

```bash
# ANTHROPIC_API_KEY must be an Admin API key with the write:claude_code_managed_settings scope.
curl "https://api.anthropic.com/v1/organizations/claude_code/managed_settings/rbac_groups/$RBAC_GROUP_ID" \
    -H 'Content-Type: application/json' \
    -H 'anthropic-version: 2026-10-21' \
    -H 'anthropic-beta: ce-claude-code-managed-settings-2026-10-06' \
    -H "Authorization: Bearer $ANTHROPIC_API_KEY" \
    -d '{
          "settings": {
            "permissions": {
              "deny": [
                "Read(./.env)"
              ]
            }
          }
        }'
```

##### Response (200)

```json
{
  "created_at": "2019-12-27T18:11:19.117Z",
  "rbac_group_id": "rbac_group_012rppKaSVsmTo6NqRDXQXNF",
  "rbac_group_status": {
    "type": "active"
  },
  "settings": {
    "foo": "bar"
  },
  "type": "claude_code_rbac_group_managed_settings",
  "updated_at": "2019-12-27T18:11:19.117Z"
}
```

### Delete RBAC Group Claude Code Managed Settings

**DELETE** `/v1/organizations/claude_code/managed_settings/rbac_groups/{rbac_group_id}`

Delete an RBAC Group's Claude Code managed settings and remove the group from `rbac_group_order`.

A group with no settings returns `404` with the error code `rbac_group_managed_settings_not_found`. If you retry a delete that returned `503` and receive that code, the settings are gone.

**Accepted credentials:** an organization-level Admin API key with the `write:claude_code_managed_settings` scope.

Every request must include the beta header `anthropic-beta: ce-claude-code-managed-settings-2026-10-06`. A request without it, or from an organization not enabled for this beta, returns `404`. The Claude Code Managed Settings API is in beta and is available to Claude Enterprise organizations only.

A write that returns `503` may still have been applied. Retrying it is safe.
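
These rules can be combined into a delete that retries on `503` and counts `rbac_group_managed_settings_not_found` as success only after such a retry. This is a minimal sketch: the `delete_group_settings` helper is hypothetical, and the three attempts and the `RETRY_DELAY` variable are assumptions.

```bash
# Hypothetical helper: deletes the settings of the RBAC Group whose ID is the first argument.
# Assumption: three attempts and a RETRY_DELAY pause (seconds) are illustrative choices.
delete_group_settings() {
  local url="https://api.anthropic.com/v1/organizations/claude_code/managed_settings/rbac_groups/$1"
  local saw_503=false attempt response status
  for attempt in 1 2 3; do
    # -w appends the status code on its own line after the body.
    response=$(curl -sS -X DELETE -w '\n%{http_code}' "$url" \
      -H 'anthropic-version: 2026-10-21' \
      -H 'anthropic-beta: ce-claude-code-managed-settings-2026-10-06' \
      -H "Authorization: Bearer $ANTHROPIC_API_KEY") || return 1
    status=$(printf '%s\n' "$response" | tail -n 1)
    case $status in
      200)
        echo deleted
        return 0
        ;;
      503)
        # The delete may have been applied, so remember this before retrying.
        saw_503=true
        sleep "${RETRY_DELAY:-1}"
        ;;
      404)
        # After a 503, this error code means the settings are gone.
        if [ "$saw_503" = true ] &&
          printf '%s' "$response" | grep -q '"rbac_group_managed_settings_not_found"'; then
          echo deleted
          return 0
        fi
        break
        ;;
      *) break ;;
    esac
  done
  echo "delete failed with HTTP $status on attempt $attempt" >&2
  return 1
}

# Usage: delete_group_settings "$RBAC_GROUP_ID"
```

Matching the error code matters because a missing beta header also returns `404`.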

#### Path parameters

- `rbac_group_id: string`

  The RBAC Group's ID, prefixed `rbac_group_`.

#### Headers

- `"anthropic-version": optional string`

  The version of the Claude API you want to use.

  Read more about [versioning and our version history](https://platform.claude.com/docs/en/api/versioning?sdk=http).

- `"anthropic-beta": array of AnthropicBeta`

  This endpoint is in beta: requests must send `ce-claude-code-managed-settings-2026-10-06` in this header.

  - `string`

  - `"computer-use-2024-10-22"`

  - `"computer-use-2025-01-24"`

  - `"output-128k-2025-02-19"`

  - `"mcp-client-2025-04-04"`

  - `"mcp-client-2025-11-20"`

  - `"dev-full-thinking-2025-05-14"`

  - `"interleaved-thinking-2025-05-14"`

  - `"code-execution-2025-05-22"`

  - `"context-1m-2025-08-07"`

  - `"context-management-2025-06-27"`

  - `"model-context-window-exceeded-2025-08-26"`

  - `"fast-mode-2026-02-01"`

  - `"output-300k-2026-03-24"`

  - `"user-profiles-2026-03-24"`

  - `"user-profiles-2026-08-18"`

  - `"user-profiles-2026-09-04"`

  - `"advisor-tool-2026-03-01"`

  - `"managed-agents-2026-04-01"`

  - `"dreaming-2026-04-21"`

  - `"thinking-token-count-2026-05-13"`

  - `"server-side-fallback-2026-06-01"`

  - `"server-side-fallback-2026-07-01"`

  - `"fallback-credit-2026-06-01"`

  - `"fallback-credit-2026-07-01"`

  - `"agent-memory-2026-07-22"`

  - `"mid-conversation-tool-changes-2026-07-01"`

  - `"compact-2026-01-12"`

  - `"computer-use-2025-11-24"`

  - `"mcp-tunnels-2026-06-22"`

  - `"structured-outputs-2025-11-13"`

  - `"task-budgets-2026-03-13"`

  - `"thinking-display-updates-2026-08-18"`

  - `"mid-conversation-output-config-2026-07-01"`

  - `"thinking-binding-controls-2026-08-01"`

  - `"mid-conversation-system-clear-at-2026-08-21"`

  - `"compact-2026-09-04"`

  - `"inline-tools-2026-09-15"`

  - `"mcp-client-2026-09-15"`

  - `"ce-plugins-2026-09-01"`

  - `"spend-limit-reads-2026-09-26"`

  - `"telemetry-destinations-2026-08-11"`

  - `"webhooks-2026-10-07"`

  - `"admin-user-sign-out-2026-10-08"`

  - `"message-threads-2026-08-12"`

  - `"analytics-usage-cost-2026-08-24"`

  - `"experimental-claude-tag-2026-10-21"`

  - `"admin-ip-allowlist-2026-10-22"`

  - `"ce-claude-code-managed-settings-2026-10-06"`

  - `"ce-connectors-2026-09-16"`

  - `"ce-project-tags-2026-10-09"`

  - `"efs-2026-10-01"`

  - `"google-managed-data-controls-2026-09-01"`

  - `"mcp-client-2026-11-21"`

  - `"platform-efs-attestation-2026-11-05"`

  - `"resumption-2026-10-08"`

  - `"thinking-display-titles-2026-12-01"`

  - `"user-profiles-billing-2026-10-01"`

#### Returns

- `BetaDeletedClaudeCodeRBACGroupManagedSettings object`

  - `type: "claude_code_rbac_group_managed_settings_deleted"`

    Always `claude_code_rbac_group_managed_settings_deleted`.

    default: claude_code_rbac_group_managed_settings_deleted

  - `rbac_group_id: string`

    The RBAC Group's ID, prefixed `rbac_group_`.

#### Errors

Any method can also return the general [HTTP errors](https://platform.claude.com/docs/en/api/errors?sdk=http).

Each code below is the value of `error.details.error_code` in the response body.

- `cmek_key_disabled` (HTTP status 400)

  The workspace's customer-managed encryption key is disabled or revoked. Re-enable the key, then retry.

- `settings_history_limit_exceeded` (HTTP status 400)

  The organization has reached its settings history limit, a cap on stored versions of its settings documents. Nothing in the API or claude.ai lowers the count, so contact support. Creating or deleting group settings, creating or clearing the default settings, and reordering are refused. Changing the mode still works, unless it would copy the organization settings into a new default.

- `sandbox_egress_restricted` (HTTP status 403)

  The request came from a Claude sandbox with restricted network access, and such a sandbox is not allowed to make this request. Send it from outside the sandbox, or from a sandbox with unrestricted network access.

- `rbac_group_managed_settings_not_found` (HTTP status 404)

  This RBAC Group has no Claude Code managed settings.

#### Example

```bash
# ANTHROPIC_API_KEY must be an Admin API key with the write:claude_code_managed_settings scope.
curl "https://api.anthropic.com/v1/organizations/claude_code/managed_settings/rbac_groups/$RBAC_GROUP_ID" \
    -X DELETE \
    -H 'anthropic-version: 2026-10-21' \
    -H 'anthropic-beta: ce-claude-code-managed-settings-2026-10-06' \
    -H "Authorization: Bearer $ANTHROPIC_API_KEY"
```

##### Response (200)

```json
{
  "rbac_group_id": "rbac_group_012rppKaSVsmTo6NqRDXQXNF",
  "type": "claude_code_rbac_group_managed_settings_deleted"
}
```

## Managed Settings › RBAC Group Default

### Get RBAC Group Default Claude Code Managed Settings

**GET** `/v1/organizations/claude_code/managed_settings/rbac_group_default`

Retrieve the default Claude Code managed settings. In `rbac_groups` mode, members who belong to no RBAC Group in `rbac_group_order` receive these settings.

**Accepted credentials:** an organization-level Admin API key with the `read:claude_code_managed_settings` scope.

Every request must include the beta header `anthropic-beta: ce-claude-code-managed-settings-2026-10-06`. A request without it, or from an organization not enabled for this beta, returns `404`. The Claude Code Managed Settings API is in beta and is available to Claude Enterprise organizations only.
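
The rule for who receives the default in `rbac_groups` mode can be sketched as a membership check. The `receives_default` helper and the group IDs below are hypothetical, and the sketch assumes you already know the member's groups and the IDs in `rbac_group_order`.

```bash
# Hypothetical helper: succeeds when none of the member's groups appear in the order.
# First argument: the member's group IDs, separated by spaces.
# Remaining arguments: the group IDs in rbac_group_order.
receives_default() {
  local member_groups=" $1 " group
  shift
  for group in "$@"; do
    # The surrounding spaces make this a whole-ID match rather than a substring match.
    case $member_groups in
      *" $group "*) return 1 ;;
    esac
  done
  return 0
}

# Usage with hypothetical IDs:
# receives_default "rbac_group_a rbac_group_b" rbac_group_c && echo 'gets the default'
```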

#### Headers

- `"anthropic-version": optional string`

  The version of the Claude API you want to use.

  Read more about [versioning and our version history](https://platform.claude.com/docs/en/api/versioning?sdk=http).

- `"anthropic-beta": array of AnthropicBeta`

  This endpoint is in beta: requests must send `ce-claude-code-managed-settings-2026-10-06` in this header.

  - `string`

  - `"computer-use-2024-10-22"`

  - `"computer-use-2025-01-24"`

  - `"output-128k-2025-02-19"`

  - `"mcp-client-2025-04-04"`

  - `"mcp-client-2025-11-20"`

  - `"dev-full-thinking-2025-05-14"`

  - `"interleaved-thinking-2025-05-14"`

  - `"code-execution-2025-05-22"`

  - `"context-1m-2025-08-07"`

  - `"context-management-2025-06-27"`

  - `"model-context-window-exceeded-2025-08-26"`

  - `"fast-mode-2026-02-01"`

  - `"output-300k-2026-03-24"`

  - `"user-profiles-2026-03-24"`

  - `"user-profiles-2026-08-18"`

  - `"user-profiles-2026-09-04"`

  - `"advisor-tool-2026-03-01"`

  - `"managed-agents-2026-04-01"`

  - `"dreaming-2026-04-21"`

  - `"thinking-token-count-2026-05-13"`

  - `"server-side-fallback-2026-06-01"`

  - `"server-side-fallback-2026-07-01"`

  - `"fallback-credit-2026-06-01"`

  - `"fallback-credit-2026-07-01"`

  - `"agent-memory-2026-07-22"`

  - `"mid-conversation-tool-changes-2026-07-01"`

  - `"compact-2026-01-12"`

  - `"computer-use-2025-11-24"`

  - `"mcp-tunnels-2026-06-22"`

  - `"structured-outputs-2025-11-13"`

  - `"task-budgets-2026-03-13"`

  - `"thinking-display-updates-2026-08-18"`

  - `"mid-conversation-output-config-2026-07-01"`

  - `"thinking-binding-controls-2026-08-01"`

  - `"mid-conversation-system-clear-at-2026-08-21"`

  - `"compact-2026-09-04"`

  - `"inline-tools-2026-09-15"`

  - `"mcp-client-2026-09-15"`

  - `"ce-plugins-2026-09-01"`

  - `"spend-limit-reads-2026-09-26"`

  - `"telemetry-destinations-2026-08-11"`

  - `"webhooks-2026-10-07"`

  - `"admin-user-sign-out-2026-10-08"`

  - `"message-threads-2026-08-12"`

  - `"analytics-usage-cost-2026-08-24"`

  - `"experimental-claude-tag-2026-10-21"`

  - `"admin-ip-allowlist-2026-10-22"`

  - `"ce-claude-code-managed-settings-2026-10-06"`

  - `"ce-connectors-2026-09-16"`

  - `"ce-project-tags-2026-10-09"`

  - `"efs-2026-10-01"`

  - `"google-managed-data-controls-2026-09-01"`

  - `"mcp-client-2026-11-21"`

  - `"platform-efs-attestation-2026-11-05"`

  - `"resumption-2026-10-08"`

  - `"thinking-display-titles-2026-12-01"`

  - `"user-profiles-billing-2026-10-01"`

#### Returns

- `BetaClaudeCodeRBACGroupDefaultManagedSettings object`

  - `type: "claude_code_rbac_group_default_managed_settings"`

    Always `claude_code_rbac_group_default_managed_settings`.

    default: claude_code_rbac_group_default_managed_settings

  - `settings: map[unknown] or null`

    The default settings document, or `null` if none are set or the document can no longer be read. To tell these cases apart, check `updated_at`, which is `null` only when none are set. An unreadable document stays `null` until it is replaced.

  - `updated_at: string or null`

    When the default settings last changed, in RFC 3339 format, or `null` if none are set.

    format: date-time
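
Together, `settings` and `updated_at` distinguish three states. Here is a minimal sketch using `jq`; the `default_state` helper and the state names it prints are hypothetical.

```bash
# Hypothetical helper: reads a default-settings response on stdin and prints its state.
default_state() {
  jq -r '
    # updated_at is null only when no default is set, so check it first.
    if .updated_at == null then "not_set"
    elif .settings == null then "unreadable"
    else "set" end
  '
}

# Usage: default_state < response.json
```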

#### Errors

Any method can also return the general [HTTP errors](https://platform.claude.com/docs/en/api/errors?sdk=http).

Each code below is the value of `error.details.error_code` in the response body.

- `cmek_feature_unsupported` (HTTP status 400)

  This stored settings document currently cannot be read or replaced. Contact support, or, if you no longer need these settings, delete the group's settings or clear the default.

- `cmek_key_disabled` (HTTP status 400)

  The workspace's customer-managed encryption key is disabled or revoked. Re-enable the key, then retry.

#### Example

```bash
# ANTHROPIC_API_KEY must be an Admin API key with the read:claude_code_managed_settings scope.
curl https://api.anthropic.com/v1/organizations/claude_code/managed_settings/rbac_group_default \
    -H 'anthropic-version: 2026-10-21' \
    -H 'anthropic-beta: ce-claude-code-managed-settings-2026-10-06' \
    -H "Authorization: Bearer $ANTHROPIC_API_KEY"
```

##### Response (200)

```json
{
  "settings": {
    "foo": "bar"
  },
  "type": "claude_code_rbac_group_default_managed_settings",
  "updated_at": "2019-12-27T18:11:19.117Z"
}
```

### Update RBAC Group Default Claude Code Managed Settings

**POST** `/v1/organizations/claude_code/managed_settings/rbac_group_default`

Set or replace the default Claude Code managed settings, or clear them with `null`.

**Accepted credentials:** an organization-level Admin API key with the `write:claude_code_managed_settings` scope.

Every request must include the beta header `anthropic-beta: ce-claude-code-managed-settings-2026-10-06`. A request without it, or from an organization not enabled for this beta, returns `404`. The Claude Code Managed Settings API is in beta and is available to Claude Enterprise organizations only.

A write that returns `503` may still have been applied. Retrying it is safe.

#### Headers

- `"anthropic-version": optional string`

  The version of the Claude API you want to use.

  Read more about [versioning and our version history](https://platform.claude.com/docs/en/api/versioning?sdk=http).

- `"anthropic-beta": array of AnthropicBeta`

  This endpoint is in beta: requests must send `ce-claude-code-managed-settings-2026-10-06` in this header.

  - `string`

  - `"computer-use-2024-10-22"`

  - `"computer-use-2025-01-24"`

  - `"output-128k-2025-02-19"`

  - `"mcp-client-2025-04-04"`

  - `"mcp-client-2025-11-20"`

  - `"dev-full-thinking-2025-05-14"`

  - `"interleaved-thinking-2025-05-14"`

  - `"code-execution-2025-05-22"`

  - `"context-1m-2025-08-07"`

  - `"context-management-2025-06-27"`

  - `"model-context-window-exceeded-2025-08-26"`

  - `"fast-mode-2026-02-01"`

  - `"output-300k-2026-03-24"`

  - `"user-profiles-2026-03-24"`

  - `"user-profiles-2026-08-18"`

  - `"user-profiles-2026-09-04"`

  - `"advisor-tool-2026-03-01"`

  - `"managed-agents-2026-04-01"`

  - `"dreaming-2026-04-21"`

  - `"thinking-token-count-2026-05-13"`

  - `"server-side-fallback-2026-06-01"`

  - `"server-side-fallback-2026-07-01"`

  - `"fallback-credit-2026-06-01"`

  - `"fallback-credit-2026-07-01"`

  - `"agent-memory-2026-07-22"`

  - `"mid-conversation-tool-changes-2026-07-01"`

  - `"compact-2026-01-12"`

  - `"computer-use-2025-11-24"`

  - `"mcp-tunnels-2026-06-22"`

  - `"structured-outputs-2025-11-13"`

  - `"task-budgets-2026-03-13"`

  - `"thinking-display-updates-2026-08-18"`

  - `"mid-conversation-output-config-2026-07-01"`

  - `"thinking-binding-controls-2026-08-01"`

  - `"mid-conversation-system-clear-at-2026-08-21"`

  - `"compact-2026-09-04"`

  - `"inline-tools-2026-09-15"`

  - `"mcp-client-2026-09-15"`

  - `"ce-plugins-2026-09-01"`

  - `"spend-limit-reads-2026-09-26"`

  - `"telemetry-destinations-2026-08-11"`

  - `"webhooks-2026-10-07"`

  - `"admin-user-sign-out-2026-10-08"`

  - `"message-threads-2026-08-12"`

  - `"analytics-usage-cost-2026-08-24"`

  - `"experimental-claude-tag-2026-10-21"`

  - `"admin-ip-allowlist-2026-10-22"`

  - `"ce-claude-code-managed-settings-2026-10-06"`

  - `"ce-connectors-2026-09-16"`

  - `"ce-project-tags-2026-10-09"`

  - `"efs-2026-10-01"`

  - `"google-managed-data-controls-2026-09-01"`

  - `"mcp-client-2026-11-21"`

  - `"platform-efs-attestation-2026-11-05"`

  - `"resumption-2026-10-08"`

  - `"thinking-display-titles-2026-12-01"`

  - `"user-profiles-billing-2026-10-01"`

#### Body parameters

- `settings: map[unknown] or null`

  The whole settings document, a JSON object of Claude Code managed settings, or `null` to clear the default settings. A document replaces any stored document. It can be at most 1 MiB, measured as compact JSON with non-ASCII characters written as Unicode escapes.
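
Clearing the default uses this same `POST` request with an explicit `null`. This is a minimal sketch; the `clear_default_settings` function name is hypothetical.

```bash
# Hypothetical helper: clears the default settings by sending an explicit JSON null.
clear_default_settings() {
  curl -sS https://api.anthropic.com/v1/organizations/claude_code/managed_settings/rbac_group_default \
    -H 'Content-Type: application/json' \
    -H 'anthropic-version: 2026-10-21' \
    -H 'anthropic-beta: ce-claude-code-managed-settings-2026-10-06' \
    -H "Authorization: Bearer $ANTHROPIC_API_KEY" \
    -d '{"settings": null}'
}

# Usage: clear_default_settings
```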

#### Returns

- `BetaClaudeCodeRBACGroupDefaultManagedSettings object`

  - `type: "claude_code_rbac_group_default_managed_settings"`

    Always `claude_code_rbac_group_default_managed_settings`.

    default: claude_code_rbac_group_default_managed_settings

  - `settings: map[unknown] or null`

    The default settings document, or `null` if none are set or the document can no longer be read. To tell these cases apart, check `updated_at`, which is `null` only when none are set. An unreadable document stays `null` until it is replaced.

  - `updated_at: string or null`

    When the default settings last changed, in RFC 3339 format, or `null` if none are set.

    format: date-time

#### Errors

Any method can also return the general [HTTP errors](https://platform.claude.com/docs/en/api/errors?sdk=http).

Each code below is the value of `error.details.error_code` in the response body.

- `cmek_feature_unsupported` (HTTP status 400)

  This stored settings document currently cannot be read or replaced. Contact support, or, if you no longer need these settings, delete the group's settings or clear the default.

- `cmek_key_disabled` (HTTP status 400)

  The workspace's customer-managed encryption key is disabled or revoked. Re-enable the key, then retry.

- `request_body_timeout` (HTTP status 400)

  The request body did not finish arriving in time, so nothing was done. Send a smaller body, or send it over a faster connection.

- `settings_document_limit_exceeded` (HTTP status 400)

  The organization has reached its limit of settings documents, counting unused ones. An owner can remove unused documents in claude.ai. Deleting a group's settings or clearing the default settings also frees a document, if nothing else uses it. None of these works once the organization has also reached its settings history limit.

- `settings_history_limit_exceeded` (HTTP status 400)

  The organization has reached its settings history limit, a cap on stored versions of its settings documents. Nothing in the API or claude.ai lowers the count, so contact support. Creating or deleting group settings, creating or clearing the default settings, and reordering are refused. Changing the mode still works, unless it would copy the organization settings into a new default.

- `sandbox_egress_restricted` (HTTP status 403)

  The request came from a Claude sandbox with restricted network access, and such a sandbox is not allowed to make this request. Send it from outside the sandbox, or from a sandbox with unrestricted network access.

#### Example

```bash
# ANTHROPIC_API_KEY must be an Admin API key with the write:claude_code_managed_settings scope.
curl https://api.anthropic.com/v1/organizations/claude_code/managed_settings/rbac_group_default \
    -H 'Content-Type: application/json' \
    -H 'anthropic-version: 2026-10-21' \
    -H 'anthropic-beta: ce-claude-code-managed-settings-2026-10-06' \
    -H "Authorization: Bearer $ANTHROPIC_API_KEY" \
    -d '{
          "settings": {
            "permissions": {
              "deny": [
                "Read(./.env)"
              ]
            }
          }
        }'
```

##### Response (200)

```json
{
  "settings": {
    "foo": "bar"
  },
  "type": "claude_code_rbac_group_default_managed_settings",
  "updated_at": "2019-12-27T18:11:19.117Z"
}
```
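
Because an update replaces the whole document, changing one key means reading the current default, editing it, and sending it all back. The sketch below adds one `permissions.deny` rule that way using `jq`. The `add_default_deny_rule` helper and the sample rule are hypothetical, and it assumes the API key has both the read and write scopes.

```bash
# Hypothetical helper: adds the first argument to permissions.deny in the default settings.
# Assumption: ANTHROPIC_API_KEY has both the read and write managed-settings scopes.
add_default_deny_rule() {
  local url=https://api.anthropic.com/v1/organizations/claude_code/managed_settings/rbac_group_default
  local current body
  # -f makes curl fail on an HTTP error, so a failed read is never written back.
  current=$(curl -fsS "$url" \
    -H 'anthropic-version: 2026-10-21' \
    -H 'anthropic-beta: ce-claude-code-managed-settings-2026-10-06' \
    -H "Authorization: Bearer $ANTHROPIC_API_KEY") || return 1
  # Stop on an unreadable document; start from an empty object when no default is set.
  # unique removes duplicate rules and sorts the list.
  body=$(printf '%s' "$current" | jq -c --arg rule "$1" '
    if .settings == null and .updated_at != null then
      error("stored document is unreadable")
    else
      {settings: ((.settings // {})
        | .permissions.deny = ((.permissions.deny // []) + [$rule] | unique))}
    end') || return 1
  # Send the body on stdin so a large document does not hit argument length limits.
  printf '%s' "$body" | curl -fsS "$url" \
    -H 'Content-Type: application/json' \
    -H 'anthropic-version: 2026-10-21' \
    -H 'anthropic-beta: ce-claude-code-managed-settings-2026-10-06' \
    -H "Authorization: Bearer $ANTHROPIC_API_KEY" \
    --data-binary @-
}

# Usage with a hypothetical rule: add_default_deny_rule 'Read(./secrets/**)'
```

The sketch has no protection against concurrent edits, so a change made between the read and the write would be overwritten.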