---
title: MCP Tunnels
url: https://platform.claude.com/docs/en/api/beta/organization/mcp_tunnels
---

# MCP Tunnels

## List Tunnels

**GET** `/v1/organizations/tunnels`

**Deprecated.** This Admin API endpoint is superseded by `/v1/tunnels` on the Claude API and will be removed after a migration window. New integrations should use [`/v1/tunnels`](https://platform.claude.com/docs/en/api/beta/tunnels?sdk=http) with the `anthropic-beta: mcp-tunnels-2026-06-22` header and a Workload Identity Federation (WIF) token carrying the `workspace:manage_tunnels` scope. Existing integrations continue to work with the `mcp-tunnels-2026-05-19` header and `org:manage_tunnels` scope during the migration window.

List the organization's tunnels.

Results span the caller's organization and are ordered by creation time
(newest first). Use `workspace_id` to filter to a single workspace.
Archived tunnels are excluded unless `include_archived` is `true`.
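
During the migration window, a script can keep the path, beta header, and credential for each API generation in one place. The following is a minimal sketch. The `list_tunnels` function and the `WIF_TOKEN` variable are hypothetical. It assumes that `GET /v1/tunnels` lists tunnels, that the WIF token is sent as a bearer token, and that the same `anthropic-version` value applies; confirm these against the `/v1/tunnels` reference.

```bash
# Hypothetical helper: list tunnels through the legacy or the current endpoint.
list_tunnels() {
  local endpoint beta token
  case "${1:-legacy}" in
    legacy)
      # Deprecated Admin API: needs the org:manage_tunnels scope.
      endpoint='/v1/organizations/tunnels'
      beta='mcp-tunnels-2026-05-19'
      token=$ANTHROPIC_API_KEY
      ;;
    current)
      # Assumption: GET /v1/tunnels lists tunnels and accepts a bearer token.
      # WIF_TOKEN (hypothetical name) needs the workspace:manage_tunnels scope.
      endpoint='/v1/tunnels'
      beta='mcp-tunnels-2026-06-22'
      token=$WIF_TOKEN
      ;;
    *)
      echo "usage: list_tunnels [legacy|current]" >&2
      return 2
      ;;
  esac
  # Assumption: both endpoints accept the same anthropic-version value.
  curl -sS --fail "https://api.anthropic.com$endpoint" \
      -H 'anthropic-version: 2026-10-21' \
      -H "anthropic-beta: $beta" \
      -H "Authorization: Bearer $token"
}
```

Keeping the three values together prevents pairing the new path with the old beta header.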

### Query parameters

- `include_archived: optional boolean`

  Include archived tunnels in the results. Archived tunnels are excluded by
  default.

  default: false

- `limit: optional number`

  Maximum number of tunnels to return in a single page.

  default: 20, minimum: 1, maximum: 1000

- `page: optional string`

  Opaque pagination cursor from a previous response's `next_page`. Omit to
  fetch the first page.

- `workspace_id: optional string`

  Return only tunnels in this Workspace. Accepts a `wrkspc_`-prefixed
  Workspace ID; omit to list tunnels across all Workspaces.
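
The query parameters above can be combined in one request. This is a minimal sketch: the `list_workspace_tunnels` function is hypothetical, the page size of 100 is arbitrary, and it assumes the boolean is serialized as the literal `true`.

```bash
# Hypothetical helper: list active and archived tunnels in one Workspace.
list_workspace_tunnels() {
  # Workspace IDs carry the wrkspc_ prefix; reject anything else early.
  case "$1" in
    wrkspc_?*) ;;
    *) echo "expected a wrkspc_-prefixed Workspace ID" >&2; return 2 ;;
  esac
  # -G sends the --data-urlencode values as a query string on a GET request.
  # Assumption: booleans are serialized as the literal "true".
  curl -sS --fail -G https://api.anthropic.com/v1/organizations/tunnels \
      --data-urlencode "workspace_id=$1" \
      --data-urlencode 'include_archived=true' \
      --data-urlencode 'limit=100' \
      -H 'anthropic-version: 2026-10-21' \
      -H 'anthropic-beta: mcp-tunnels-2026-05-19' \
      -H "Authorization: Bearer $ANTHROPIC_API_KEY"
}
```

For example, run `list_workspace_tunnels wrkspc_01AbCdEfGhJkLmNpQrStUvWx`.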

### Headers

- `"anthropic-version": optional string`

  The version of the Claude API you want to use.

  Read more about [versioning and our version history](https://platform.claude.com/docs/en/api/versioning?sdk=http).

- `"anthropic-beta": array of AnthropicBeta`

  This endpoint is in beta: requests must send `mcp-tunnels-2026-05-19` in this header.

  - `string`

  - `"computer-use-2024-10-22"`

  - `"computer-use-2025-01-24"`

  - `"output-128k-2025-02-19"`

  - `"mcp-client-2025-04-04"`

  - `"mcp-client-2025-11-20"`

  - `"dev-full-thinking-2025-05-14"`

  - `"interleaved-thinking-2025-05-14"`

  - `"code-execution-2025-05-22"`

  - `"context-1m-2025-08-07"`

  - `"context-management-2025-06-27"`

  - `"model-context-window-exceeded-2025-08-26"`

  - `"fast-mode-2026-02-01"`

  - `"output-300k-2026-03-24"`

  - `"user-profiles-2026-03-24"`

  - `"user-profiles-2026-08-18"`

  - `"user-profiles-2026-09-04"`

  - `"advisor-tool-2026-03-01"`

  - `"managed-agents-2026-04-01"`

  - `"dreaming-2026-04-21"`

  - `"thinking-token-count-2026-05-13"`

  - `"server-side-fallback-2026-06-01"`

  - `"server-side-fallback-2026-07-01"`

  - `"fallback-credit-2026-06-01"`

  - `"fallback-credit-2026-07-01"`

  - `"agent-memory-2026-07-22"`

  - `"mid-conversation-tool-changes-2026-07-01"`

  - `"compact-2026-01-12"`

  - `"computer-use-2025-11-24"`

  - `"mcp-tunnels-2026-06-22"`

  - `"structured-outputs-2025-11-13"`

  - `"task-budgets-2026-03-13"`

  - `"thinking-display-updates-2026-08-18"`

  - `"mid-conversation-output-config-2026-07-01"`

  - `"thinking-binding-controls-2026-08-01"`

  - `"mid-conversation-system-clear-at-2026-08-21"`

  - `"compact-2026-09-04"`

  - `"inline-tools-2026-09-15"`

  - `"mcp-client-2026-09-15"`

  - `"ce-plugins-2026-09-01"`

  - `"spend-limit-reads-2026-09-26"`

  - `"telemetry-destinations-2026-08-11"`

  - `"webhooks-2026-10-07"`

  - `"admin-user-sign-out-2026-10-08"`

  - `"message-threads-2026-08-12"`

  - `"analytics-usage-cost-2026-08-24"`

  - `"experimental-claude-tag-2026-10-21"`

  - `"admin-ip-allowlist-2026-10-22"`

  - `"ce-claude-code-managed-settings-2026-10-06"`

  - `"ce-connectors-2026-09-16"`

  - `"ce-project-tags-2026-10-09"`

  - `"efs-2026-10-01"`

  - `"google-managed-data-controls-2026-09-01"`

  - `"mcp-client-2026-11-21"`

  - `"platform-efs-attestation-2026-11-05"`

  - `"resumption-2026-10-08"`

  - `"thinking-display-titles-2026-12-01"`

  - `"user-profiles-billing-2026-10-01"`

### Returns

- `data: array of BetaOrganizationTunnel`

  - `type: "tunnel"`

    Object type. Always `tunnel` for Tunnels.

    default: tunnel

  - `id: string`

    ID of the Tunnel.

  - `archived_at: string or null`

    RFC 3339 datetime string indicating when the Tunnel was archived, or
    `null` if it is not archived.

    format: date-time

  - `created_at: string`

    RFC 3339 datetime string indicating when the Tunnel was created.

    format: date-time

  - `display_name: string or null`

    Human-readable name for the Tunnel (1–255 characters), or `null` if unset or
    withheld.

  - `domain: string`

    Anthropic-assigned hostname for the Tunnel. MCP server URLs whose host is a
    subdomain of this value are routed through the Tunnel. Globally unique and
    never reused, even after the Tunnel is archived.

  - `workspace_id: string or null`

    ID of the Workspace this Tunnel belongs to. May be `null` for a Tunnel in
    the default Workspace. A Tunnel never moves to another Workspace.

- `next_page: string or null`

  Opaque cursor for the next page, or `null` if there are no more results.

### Errors

Any method can also return the general [HTTP errors](https://platform.claude.com/docs/en/api/errors?sdk=http).

Each code below is the value of `error.details.error_code` in the response body.

- `sandbox_egress_restricted` (HTTP status 403)

  The request came from a Claude sandbox with restricted network access, and such sandboxes are not allowed to make this request. Send it from outside the sandbox, or from a sandbox with unrestricted network access.
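
A client can branch on `error.details.error_code` instead of matching message text. This is a minimal sketch: the `explain_tunnel_error` function and its messages are hypothetical, and it assumes `error_code` appears only once in the body. It uses `sed` to avoid extra dependencies; a JSON parser such as `jq` is more robust.

```bash
# Hypothetical helper: read an error response body on stdin and print a hint.
explain_tunnel_error() {
  local code
  # Assumption: "error_code" occurs once, under error.details.
  code=$(tr -d '\n' |
    sed -n 's/.*"error_code"[[:space:]]*:[[:space:]]*"\([^"]*\)".*/\1/p')
  case "$code" in
    sandbox_egress_restricted)
      echo "send the request from outside the restricted sandbox" ;;
    '')
      # No specific code: fall back to the general HTTP errors.
      echo "no error_code; check the HTTP status" ;;
    *)
      echo "unrecognized error_code: $code" ;;
  esac
}
```

Call `curl` without `--fail` when piping into this function, because `--fail` suppresses the error body.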

### Example

```bash
curl https://api.anthropic.com/v1/organizations/tunnels \
    -H 'anthropic-version: 2026-10-21' \
    -H 'anthropic-beta: mcp-tunnels-2026-05-19' \
    -H "Authorization: Bearer $ANTHROPIC_API_KEY"
```

#### Response (200)

```json
{
  "data": [
    {
      "id": "tnl_01Hx9Kp2RtQvMn3sWbYdLcF8",
      "archived_at": "2024-11-01T23:59:27.427722Z",
      "created_at": "2024-10-30T23:58:27.427722Z",
      "display_name": "Production",
      "domain": "a1b2c3d4.tunnel.anthropic.com",
      "type": "tunnel",
      "workspace_id": "wrkspc_01AbCdEfGhJkLmNpQrStUvWx"
    }
  ],
  "next_page": "page_MjAyNS0wNS0xNFQwMDowMDowMFo="
}
```
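
To fetch every tunnel, pass each response's `next_page` back as `page` until it is `null`. The following is a minimal sketch: the `list_all_tunnel_pages` function is hypothetical, and it assumes cursors never contain a double quote, so `sed` can extract them.

```bash
# Hypothetical helper: print the JSON body of every page, one after another.
list_all_tunnel_pages() {
  local page body
  page=''
  while :; do
    # Omit `page` on the first request; send the cursor on later requests.
    if [ -n "$page" ]; then
      set -- --data-urlencode "page=$page"
    else
      set --
    fi
    body=$(curl -sS --fail -G https://api.anthropic.com/v1/organizations/tunnels \
        --data-urlencode 'limit=1000' "$@" \
        -H 'anthropic-version: 2026-10-21' \
        -H 'anthropic-beta: mcp-tunnels-2026-05-19' \
        -H "Authorization: Bearer $ANTHROPIC_API_KEY") || return 1
    printf '%s\n' "$body"
    # Assumption: cursors contain no double quotes. A null cursor yields ''.
    page=$(printf '%s' "$body" | tr -d '\n' |
      sed -n 's/.*"next_page"[[:space:]]*:[[:space:]]*"\([^"]*\)".*/\1/p')
    [ -n "$page" ] || break
  done
}
```

The cursor is opaque and can contain characters such as `=`, so the sketch URL-encodes it rather than appending it to the URL directly.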

## Get Tunnel

**GET** `/v1/organizations/tunnels/{tunnel_id}`

**Deprecated.** This Admin API endpoint is superseded by `/v1/tunnels` on the Claude API and will be removed after a migration window. New integrations should use [`/v1/tunnels`](https://platform.claude.com/docs/en/api/beta/tunnels?sdk=http) with the `anthropic-beta: mcp-tunnels-2026-06-22` header and a WIF token carrying the `workspace:manage_tunnels` scope. Existing integrations continue to work with the `mcp-tunnels-2026-05-19` header and `org:manage_tunnels` scope during the migration window.

Retrieve a single tunnel in the caller's organization by ID.

### Path parameters

- `tunnel_id: string`

  ID of the Tunnel.

### Headers

- `"anthropic-version": optional string`

  The version of the Claude API you want to use.

  Read more about [versioning and our version history](https://platform.claude.com/docs/en/api/versioning?sdk=http).

- `"anthropic-beta": array of AnthropicBeta`

  This endpoint is in beta: requests must send `mcp-tunnels-2026-05-19` in this header.

  - `string`

  - `"computer-use-2024-10-22"`

  - `"computer-use-2025-01-24"`

  - `"output-128k-2025-02-19"`

  - `"mcp-client-2025-04-04"`

  - `"mcp-client-2025-11-20"`

  - `"dev-full-thinking-2025-05-14"`

  - `"interleaved-thinking-2025-05-14"`

  - `"code-execution-2025-05-22"`

  - `"context-1m-2025-08-07"`

  - `"context-management-2025-06-27"`

  - `"model-context-window-exceeded-2025-08-26"`

  - `"fast-mode-2026-02-01"`

  - `"output-300k-2026-03-24"`

  - `"user-profiles-2026-03-24"`

  - `"user-profiles-2026-08-18"`

  - `"user-profiles-2026-09-04"`

  - `"advisor-tool-2026-03-01"`

  - `"managed-agents-2026-04-01"`

  - `"dreaming-2026-04-21"`

  - `"thinking-token-count-2026-05-13"`

  - `"server-side-fallback-2026-06-01"`

  - `"server-side-fallback-2026-07-01"`

  - `"fallback-credit-2026-06-01"`

  - `"fallback-credit-2026-07-01"`

  - `"agent-memory-2026-07-22"`

  - `"mid-conversation-tool-changes-2026-07-01"`

  - `"compact-2026-01-12"`

  - `"computer-use-2025-11-24"`

  - `"mcp-tunnels-2026-06-22"`

  - `"structured-outputs-2025-11-13"`

  - `"task-budgets-2026-03-13"`

  - `"thinking-display-updates-2026-08-18"`

  - `"mid-conversation-output-config-2026-07-01"`

  - `"thinking-binding-controls-2026-08-01"`

  - `"mid-conversation-system-clear-at-2026-08-21"`

  - `"compact-2026-09-04"`

  - `"inline-tools-2026-09-15"`

  - `"mcp-client-2026-09-15"`

  - `"ce-plugins-2026-09-01"`

  - `"spend-limit-reads-2026-09-26"`

  - `"telemetry-destinations-2026-08-11"`

  - `"webhooks-2026-10-07"`

  - `"admin-user-sign-out-2026-10-08"`

  - `"message-threads-2026-08-12"`

  - `"analytics-usage-cost-2026-08-24"`

  - `"experimental-claude-tag-2026-10-21"`

  - `"admin-ip-allowlist-2026-10-22"`

  - `"ce-claude-code-managed-settings-2026-10-06"`

  - `"ce-connectors-2026-09-16"`

  - `"ce-project-tags-2026-10-09"`

  - `"efs-2026-10-01"`

  - `"google-managed-data-controls-2026-09-01"`

  - `"mcp-client-2026-11-21"`

  - `"platform-efs-attestation-2026-11-05"`

  - `"resumption-2026-10-08"`

  - `"thinking-display-titles-2026-12-01"`

  - `"user-profiles-billing-2026-10-01"`

### Returns

- `BetaOrganizationTunnel object`

  - `type: "tunnel"`

    Object type. Always `tunnel` for Tunnels.

    default: tunnel

  - `id: string`

    ID of the Tunnel.

  - `archived_at: string or null`

    RFC 3339 datetime string indicating when the Tunnel was archived, or
    `null` if it is not archived.

    format: date-time

  - `created_at: string`

    RFC 3339 datetime string indicating when the Tunnel was created.

    format: date-time

  - `display_name: string or null`

    Human-readable name for the Tunnel (1–255 characters), or `null` if unset or
    withheld.

  - `domain: string`

    Anthropic-assigned hostname for the Tunnel. MCP server URLs whose host is a
    subdomain of this value are routed through the Tunnel. Globally unique and
    never reused, even after the Tunnel is archived.

  - `workspace_id: string or null`

    ID of the Workspace this Tunnel belongs to. May be `null` for a Tunnel in
    the default Workspace. A Tunnel never moves to another Workspace.
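
The routing rule for `domain` can be approximated locally to check an MCP server URL before using it. This is a minimal sketch, not the server-side check: the `routes_through_tunnel` function is hypothetical, and it assumes hostnames compare case-insensitively and that the bare `domain` does not count as its own subdomain.

```bash
# Hypothetical helper: succeed if URL ($1) has a host under DOMAIN ($2).
routes_through_tunnel() {
  local host domain
  host=${1#*://}         # drop the scheme
  host=${host%%[/?#]*}   # drop the path, query, and fragment
  host=${host##*@}       # drop any user info
  host=${host%%:*}       # drop the port
  # Assumption: the comparison is case-insensitive.
  host=$(printf '%s' "$host" | tr 'A-Z' 'a-z')
  domain=$(printf '%s' "$2" | tr 'A-Z' 'a-z')
  # Assumption: at least one label must precede ".DOMAIN".
  case "$host" in
    ?*."$domain") return 0 ;;
    *) return 1 ;;
  esac
}
```

For example, `routes_through_tunnel https://mcp.a1b2c3d4.tunnel.anthropic.com/ a1b2c3d4.tunnel.anthropic.com` succeeds (the `mcp` label is hypothetical).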

### Errors

Any method can also return the general [HTTP errors](https://platform.claude.com/docs/en/api/errors?sdk=http).

Each code below is the value of `error.details.error_code` in the response body.

- `sandbox_egress_restricted` (HTTP status 403)

  The request came from a Claude sandbox with restricted network access, and such sandboxes are not allowed to make this request. Send it from outside the sandbox, or from a sandbox with unrestricted network access.

### Example

```bash
curl "https://api.anthropic.com/v1/organizations/tunnels/$TUNNEL_ID" \
    -H 'anthropic-version: 2026-10-21' \
    -H 'anthropic-beta: mcp-tunnels-2026-05-19' \
    -H "Authorization: Bearer $ANTHROPIC_API_KEY"
```

#### Response (200)

```json
{
  "id": "tnl_01Hx9Kp2RtQvMn3sWbYdLcF8",
  "archived_at": "2024-11-01T23:59:27.427722Z",
  "created_at": "2024-10-30T23:58:27.427722Z",
  "display_name": "Production",
  "domain": "a1b2c3d4.tunnel.anthropic.com",
  "type": "tunnel",
  "workspace_id": "wrkspc_01AbCdEfGhJkLmNpQrStUvWx"
}
```
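
Because `archived_at` is `null` only for tunnels that are not archived, it tells you whether a tunnel has been archived. This is a minimal sketch: the `tunnel_state` function and its `active` and `archived` labels are hypothetical and are not fields of the API.

```bash
# Hypothetical helper: print "active" or "archived" for the tunnel ID in $1.
tunnel_state() {
  local body
  body=$(curl -sS --fail "https://api.anthropic.com/v1/organizations/tunnels/$1" \
      -H 'anthropic-version: 2026-10-21' \
      -H 'anthropic-beta: mcp-tunnels-2026-05-19' \
      -H "Authorization: Bearer $ANTHROPIC_API_KEY") || return 1
  # archived_at is null until the tunnel is archived, then holds a timestamp.
  if printf '%s\n' "$body" |
    grep -Eq '"archived_at"[[:space:]]*:[[:space:]]*null'; then
    echo active
  else
    echo archived
  fi
}
```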

## Archive Tunnel

**POST** `/v1/organizations/tunnels/{tunnel_id}/archive`

**Deprecated.** This Admin API endpoint is superseded by `/v1/tunnels` on the Claude API and will be removed after a migration window. New integrations should use [`/v1/tunnels`](https://platform.claude.com/docs/en/api/beta/tunnels?sdk=http) with the `anthropic-beta: mcp-tunnels-2026-06-22` header and a WIF token carrying the `workspace:manage_tunnels` scope. Existing integrations continue to work with the `mcp-tunnels-2026-05-19` header and `org:manage_tunnels` scope during the migration window.

Archive a tunnel. Archival is irreversible.

Every non-archived certificate on the tunnel is archived in the same
operation, the hostname is retired and never re-allocated, and the
tunnel token is invalidated. Retrying against an already-archived
tunnel changes nothing and returns the tunnel.

### Path parameters

- `tunnel_id: string`

  ID of the Tunnel.

### Headers

- `"anthropic-version": optional string`

  The version of the Claude API you want to use.

  Read more about [versioning and our version history](https://platform.claude.com/docs/en/api/versioning?sdk=http).

- `"anthropic-beta": array of AnthropicBeta`

  This endpoint is in beta: requests must send `mcp-tunnels-2026-05-19` in this header.

  - `string`

  - `"computer-use-2024-10-22"`

  - `"computer-use-2025-01-24"`

  - `"output-128k-2025-02-19"`

  - `"mcp-client-2025-04-04"`

  - `"mcp-client-2025-11-20"`

  - `"dev-full-thinking-2025-05-14"`

  - `"interleaved-thinking-2025-05-14"`

  - `"code-execution-2025-05-22"`

  - `"context-1m-2025-08-07"`

  - `"context-management-2025-06-27"`

  - `"model-context-window-exceeded-2025-08-26"`

  - `"fast-mode-2026-02-01"`

  - `"output-300k-2026-03-24"`

  - `"user-profiles-2026-03-24"`

  - `"user-profiles-2026-08-18"`

  - `"user-profiles-2026-09-04"`

  - `"advisor-tool-2026-03-01"`

  - `"managed-agents-2026-04-01"`

  - `"dreaming-2026-04-21"`

  - `"thinking-token-count-2026-05-13"`

  - `"server-side-fallback-2026-06-01"`

  - `"server-side-fallback-2026-07-01"`

  - `"fallback-credit-2026-06-01"`

  - `"fallback-credit-2026-07-01"`

  - `"agent-memory-2026-07-22"`

  - `"mid-conversation-tool-changes-2026-07-01"`

  - `"compact-2026-01-12"`

  - `"computer-use-2025-11-24"`

  - `"mcp-tunnels-2026-06-22"`

  - `"structured-outputs-2025-11-13"`

  - `"task-budgets-2026-03-13"`

  - `"thinking-display-updates-2026-08-18"`

  - `"mid-conversation-output-config-2026-07-01"`

  - `"thinking-binding-controls-2026-08-01"`

  - `"mid-conversation-system-clear-at-2026-08-21"`

  - `"compact-2026-09-04"`

  - `"inline-tools-2026-09-15"`

  - `"mcp-client-2026-09-15"`

  - `"ce-plugins-2026-09-01"`

  - `"spend-limit-reads-2026-09-26"`

  - `"telemetry-destinations-2026-08-11"`

  - `"webhooks-2026-10-07"`

  - `"admin-user-sign-out-2026-10-08"`

  - `"message-threads-2026-08-12"`

  - `"analytics-usage-cost-2026-08-24"`

  - `"experimental-claude-tag-2026-10-21"`

  - `"admin-ip-allowlist-2026-10-22"`

  - `"ce-claude-code-managed-settings-2026-10-06"`

  - `"ce-connectors-2026-09-16"`

  - `"ce-project-tags-2026-10-09"`

  - `"efs-2026-10-01"`

  - `"google-managed-data-controls-2026-09-01"`

  - `"mcp-client-2026-11-21"`

  - `"platform-efs-attestation-2026-11-05"`

  - `"resumption-2026-10-08"`

  - `"thinking-display-titles-2026-12-01"`

  - `"user-profiles-billing-2026-10-01"`

### Returns

- `BetaOrganizationTunnel object`

  - `type: "tunnel"`

    Object type. Always `tunnel` for Tunnels.

    default: tunnel

  - `id: string`

    ID of the Tunnel.

  - `archived_at: string or null`

    RFC 3339 datetime string indicating when the Tunnel was archived, or
    `null` if it is not archived.

    format: date-time

  - `created_at: string`

    RFC 3339 datetime string indicating when the Tunnel was created.

    format: date-time

  - `display_name: string or null`

    Human-readable name for the Tunnel (1–255 characters), or `null` if unset or
    withheld.

  - `domain: string`

    Anthropic-assigned hostname for the Tunnel. MCP server URLs whose host is a
    subdomain of this value are routed through the Tunnel. Globally unique and
    never reused, even after the Tunnel is archived.

  - `workspace_id: string or null`

    ID of the Workspace this Tunnel belongs to. May be `null` for a Tunnel in
    the default Workspace. A Tunnel never moves to another Workspace.

### Errors

Any method can also return the general [HTTP errors](https://platform.claude.com/docs/en/api/errors?sdk=http).

Each code below is the value of `error.details.error_code` in the response body.

- `sandbox_egress_restricted` (HTTP status 403)

  The request came from a Claude sandbox with restricted network access, and such sandboxes are not allowed to make this request. Send it from outside the sandbox, or from a sandbox with unrestricted network access.

### Example

```bash
curl "https://api.anthropic.com/v1/organizations/tunnels/$TUNNEL_ID/archive" \
    -X POST \
    -H 'Content-Length: 0' \
    -H 'anthropic-version: 2026-10-21' \
    -H 'anthropic-beta: mcp-tunnels-2026-05-19' \
    -H "Authorization: Bearer $ANTHROPIC_API_KEY"
```

#### Response (200)

```json
{
  "id": "tnl_01Hx9Kp2RtQvMn3sWbYdLcF8",
  "archived_at": "2024-11-01T23:59:27.427722Z",
  "created_at": "2024-10-30T23:58:27.427722Z",
  "display_name": "Production",
  "domain": "a1b2c3d4.tunnel.anthropic.com",
  "type": "tunnel",
  "workspace_id": "wrkspc_01AbCdEfGhJkLmNpQrStUvWx"
}
```
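
Archival is irreversible, but repeating it changes nothing, so a script can ask for confirmation once and then retry freely. The following is a minimal sketch: the `archive_tunnel` function, the confirmation prompt, and the retry count of 3 are illustrative choices, not part of the API.

```bash
# Hypothetical helper: archive the tunnel ID in $1 after explicit confirmation.
archive_tunnel() {
  local confirm
  printf 'Archival is irreversible. Retype %s to confirm: ' "$1" >&2
  read -r confirm || return 1
  if [ "$confirm" != "$1" ]; then
    echo "confirmation did not match; nothing was archived" >&2
    return 1
  fi
  # Retrying is safe: archiving an archived tunnel just returns the tunnel.
  # The retry count of 3 is an arbitrary choice.
  curl -sS --fail --retry 3 \
      "https://api.anthropic.com/v1/organizations/tunnels/$1/archive" \
      -X POST \
      -H 'Content-Length: 0' \
      -H 'anthropic-version: 2026-10-21' \
      -H 'anthropic-beta: mcp-tunnels-2026-05-19' \
      -H "Authorization: Bearer $ANTHROPIC_API_KEY"
}
```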

## Reveal Tunnel Token

**POST** `/v1/organizations/tunnels/{tunnel_id}/reveal_token`

**Deprecated.** This Admin API endpoint is superseded by `/v1/tunnels` on the Claude API and will be removed after a migration window. New integrations should use [`/v1/tunnels`](https://platform.claude.com/docs/en/api/beta/tunnels?sdk=http) with the `anthropic-beta: mcp-tunnels-2026-06-22` header and a WIF token carrying the `workspace:manage_tunnels` scope. Existing integrations continue to work with the `mcp-tunnels-2026-05-19` header and `org:manage_tunnels` scope during the migration window.

Return the tunnel's current connection token.

The value is fetched live on each call; Anthropic does not store it.
Repeated calls return the same value until the token is rotated.
The endpoint uses `POST` so that the token does not appear in
intermediary access logs.

### Path parameters

- `tunnel_id: string`

  ID of the Tunnel.

### Headers

- `"anthropic-version": optional string`

  The version of the Claude API you want to use.

  Read more about [versioning and our version history](https://platform.claude.com/docs/en/api/versioning?sdk=http).

- `"anthropic-beta": array of AnthropicBeta`

  This endpoint is in beta: requests must send `mcp-tunnels-2026-05-19` in this header.

  - `string`

  - `"computer-use-2024-10-22"`

  - `"computer-use-2025-01-24"`

  - `"output-128k-2025-02-19"`

  - `"mcp-client-2025-04-04"`

  - `"mcp-client-2025-11-20"`

  - `"dev-full-thinking-2025-05-14"`

  - `"interleaved-thinking-2025-05-14"`

  - `"code-execution-2025-05-22"`

  - `"context-1m-2025-08-07"`

  - `"context-management-2025-06-27"`

  - `"model-context-window-exceeded-2025-08-26"`

  - `"fast-mode-2026-02-01"`

  - `"output-300k-2026-03-24"`

  - `"user-profiles-2026-03-24"`

  - `"user-profiles-2026-08-18"`

  - `"user-profiles-2026-09-04"`

  - `"advisor-tool-2026-03-01"`

  - `"managed-agents-2026-04-01"`

  - `"dreaming-2026-04-21"`

  - `"thinking-token-count-2026-05-13"`

  - `"server-side-fallback-2026-06-01"`

  - `"server-side-fallback-2026-07-01"`

  - `"fallback-credit-2026-06-01"`

  - `"fallback-credit-2026-07-01"`

  - `"agent-memory-2026-07-22"`

  - `"mid-conversation-tool-changes-2026-07-01"`

  - `"compact-2026-01-12"`

  - `"computer-use-2025-11-24"`

  - `"mcp-tunnels-2026-06-22"`

  - `"structured-outputs-2025-11-13"`

  - `"task-budgets-2026-03-13"`

  - `"thinking-display-updates-2026-08-18"`

  - `"mid-conversation-output-config-2026-07-01"`

  - `"thinking-binding-controls-2026-08-01"`

  - `"mid-conversation-system-clear-at-2026-08-21"`

  - `"compact-2026-09-04"`

  - `"inline-tools-2026-09-15"`

  - `"mcp-client-2026-09-15"`

  - `"ce-plugins-2026-09-01"`

  - `"spend-limit-reads-2026-09-26"`

  - `"telemetry-destinations-2026-08-11"`

  - `"webhooks-2026-10-07"`

  - `"admin-user-sign-out-2026-10-08"`

  - `"message-threads-2026-08-12"`

  - `"analytics-usage-cost-2026-08-24"`

  - `"experimental-claude-tag-2026-10-21"`

  - `"admin-ip-allowlist-2026-10-22"`

  - `"ce-claude-code-managed-settings-2026-10-06"`

  - `"ce-connectors-2026-09-16"`

  - `"ce-project-tags-2026-10-09"`

  - `"efs-2026-10-01"`

  - `"google-managed-data-controls-2026-09-01"`

  - `"mcp-client-2026-11-21"`

  - `"platform-efs-attestation-2026-11-05"`

  - `"resumption-2026-10-08"`

  - `"thinking-display-titles-2026-12-01"`

  - `"user-profiles-billing-2026-10-01"`

### Returns

- `BetaOrganizationTunnelToken object`

  - `type: "tunnel_token"`

    Object type. Always `tunnel_token` for Tunnel Tokens.

    default: tunnel_token

  - `id: string`

    Stable identifier for the current token value. Changes when the token is
    rotated.

  - `tunnel_token: string`

    The tunnel's connection token.

### Errors

Any method can also return the general [HTTP errors](https://platform.claude.com/docs/en/api/errors?sdk=http).

Each code below is the value of `error.details.error_code` in the response body.

- `sandbox_egress_restricted` (HTTP status 403)

  The request came from a Claude sandbox with restricted network access, and such sandboxes are not allowed to make this request. Send it from outside the sandbox, or from a sandbox with unrestricted network access.

### Example

```bash
curl "https://api.anthropic.com/v1/organizations/tunnels/$TUNNEL_ID/reveal_token" \
    -X POST \
    -H 'Content-Length: 0' \
    -H 'anthropic-version: 2026-10-21' \
    -H 'anthropic-beta: mcp-tunnels-2026-05-19' \
    -H "Authorization: Bearer $ANTHROPIC_API_KEY"
```

#### Response (200)

```json
{
  "id": "ttkn_bb97000eaec162831399ca9b6684a4fdf5be49ace5683057b017aab5c87e19e0",
  "tunnel_token": "eyJhIjoiRVhBTVBMRSIsInQiOiJFWEFNUExFIiwicyI6IkVYQU1QTEUifQ==",
  "type": "tunnel_token"
}
```
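
The response contains a secret, so it is worth keeping it out of terminal output and CI logs. This minimal sketch writes the token to an owner-only file. The `save_tunnel_token` function is hypothetical, and it assumes that the token contains no double quotes.

```bash
# Hypothetical helper: write the token for tunnel $1 to the file $2 (mode 600).
save_tunnel_token() {
  local body token
  body=$(curl -sS --fail \
      "https://api.anthropic.com/v1/organizations/tunnels/$1/reveal_token" \
      -X POST \
      -H 'Content-Length: 0' \
      -H 'anthropic-version: 2026-10-21' \
      -H 'anthropic-beta: mcp-tunnels-2026-05-19' \
      -H "Authorization: Bearer $ANTHROPIC_API_KEY") || return 1
  # Match the "tunnel_token" key (followed by a colon), not the "type" value.
  # Assumption: the token contains no double quotes.
  token=$(printf '%s' "$body" | tr -d '\n' |
    sed -n 's/.*"tunnel_token"[[:space:]]*:[[:space:]]*"\([^"]*\)".*/\1/p')
  [ -n "$token" ] || return 1
  # umask applies only to new files, so remove any existing file first.
  (umask 077 && rm -f -- "$2" && printf '%s' "$token" > "$2")
}
```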

## Rotate Tunnel Token

**POST** `/v1/organizations/tunnels/{tunnel_id}/rotate_token`

**Deprecated.** This Admin API endpoint is superseded by `/v1/tunnels` on the Claude API and will be removed after a migration window. New integrations should use [`/v1/tunnels`](https://platform.claude.com/docs/en/api/beta/tunnels?sdk=http) with the `anthropic-beta: mcp-tunnels-2026-06-22` header and a WIF token carrying the `workspace:manage_tunnels` scope. Existing integrations continue to work with the `mcp-tunnels-2026-05-19` header and `org:manage_tunnels` scope during the migration window.

Invalidate the tunnel's current token for new connections and return a fresh value.

Rotation does not sever established connections, but a connector
restarted after rotation must use the new value. The optional
`reason` is recorded for audit and operational context.

### Path parameters

- `tunnel_id: string`

  ID of the Tunnel.

### Headers

- `"anthropic-version": optional string`

  The version of the Claude API you want to use.

  Read more about [versioning and our version history](https://platform.claude.com/docs/en/api/versioning?sdk=http).

- `"anthropic-beta": array of AnthropicBeta`

  This endpoint is in beta: requests must send `mcp-tunnels-2026-05-19` in this header.

  - `string`

  - `"computer-use-2024-10-22"`

  - `"computer-use-2025-01-24"`

  - `"output-128k-2025-02-19"`

  - `"mcp-client-2025-04-04"`

  - `"mcp-client-2025-11-20"`

  - `"dev-full-thinking-2025-05-14"`

  - `"interleaved-thinking-2025-05-14"`

  - `"code-execution-2025-05-22"`

  - `"context-1m-2025-08-07"`

  - `"context-management-2025-06-27"`

  - `"model-context-window-exceeded-2025-08-26"`

  - `"fast-mode-2026-02-01"`

  - `"output-300k-2026-03-24"`

  - `"user-profiles-2026-03-24"`

  - `"user-profiles-2026-08-18"`

  - `"user-profiles-2026-09-04"`

  - `"advisor-tool-2026-03-01"`

  - `"managed-agents-2026-04-01"`

  - `"dreaming-2026-04-21"`

  - `"thinking-token-count-2026-05-13"`

  - `"server-side-fallback-2026-06-01"`

  - `"server-side-fallback-2026-07-01"`

  - `"fallback-credit-2026-06-01"`

  - `"fallback-credit-2026-07-01"`

  - `"agent-memory-2026-07-22"`

  - `"mid-conversation-tool-changes-2026-07-01"`

  - `"compact-2026-01-12"`

  - `"computer-use-2025-11-24"`

  - `"mcp-tunnels-2026-06-22"`

  - `"structured-outputs-2025-11-13"`

  - `"task-budgets-2026-03-13"`

  - `"thinking-display-updates-2026-08-18"`

  - `"mid-conversation-output-config-2026-07-01"`

  - `"thinking-binding-controls-2026-08-01"`

  - `"mid-conversation-system-clear-at-2026-08-21"`

  - `"compact-2026-09-04"`

  - `"inline-tools-2026-09-15"`

  - `"mcp-client-2026-09-15"`

  - `"ce-plugins-2026-09-01"`

  - `"spend-limit-reads-2026-09-26"`

  - `"telemetry-destinations-2026-08-11"`

  - `"webhooks-2026-10-07"`

  - `"admin-user-sign-out-2026-10-08"`

  - `"message-threads-2026-08-12"`

  - `"analytics-usage-cost-2026-08-24"`

  - `"experimental-claude-tag-2026-10-21"`

  - `"admin-ip-allowlist-2026-10-22"`

  - `"ce-claude-code-managed-settings-2026-10-06"`

  - `"ce-connectors-2026-09-16"`

  - `"ce-project-tags-2026-10-09"`

  - `"efs-2026-10-01"`

  - `"google-managed-data-controls-2026-09-01"`

  - `"mcp-client-2026-11-21"`

  - `"platform-efs-attestation-2026-11-05"`

  - `"resumption-2026-10-08"`

  - `"thinking-display-titles-2026-12-01"`

  - `"user-profiles-billing-2026-10-01"`

### Body parameters

- `reason: optional string or null`

  Optional free-text reason for the rotation, recorded for audit.

  maxLength: 1024

### Returns

- `BetaOrganizationTunnelToken object`

  - `type: "tunnel_token"`

    Object type. Always `tunnel_token` for Tunnel Tokens.

    default: tunnel_token

  - `id: string`

    Stable identifier for the current token value. Changes when the token is
    rotated.

  - `tunnel_token: string`

    The tunnel's connection token.

### Errors

Any method can also return the general [HTTP errors](https://platform.claude.com/docs/en/api/errors?sdk=http).

Each code below is the value of `error.details.error_code` in the response body.

- `sandbox_egress_restricted` (HTTP status 403)

  The request came from a Claude sandbox with restricted network access, and such sandboxes are not allowed to make this request. Send it from outside the sandbox, or from a sandbox with unrestricted network access.

### Example

```bash
curl https://api.anthropic.com/v1/organizations/tunnels/$TUNNEL_ID/rotate_token \
    -X POST \
    -H 'anthropic-version: 2026-10-21' \
    -H 'anthropic-beta: mcp-tunnels-2026-05-19' \
    -H "Authorization: Bearer $ANTHROPIC_API_KEY"
```

#### Response (200)

```json
{
  "id": "ttkn_bb97000eaec162831399ca9b6684a4fdf5be49ace5683057b017aab5c87e19e0",
  "tunnel_token": "eyJhIjoiRVhBTVBMRSIsInQiOiJFWEFNUExFIiwicyI6IkVYQU1QTEUifQ==",
  "type": "tunnel_token"
}
```
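
To record a `reason`, send it in a JSON body. The following is a minimal sketch: the `rotate_tunnel_token` function is hypothetical, and it assumes the reason is a single line with no control characters, so only backslashes and double quotes need escaping.

```bash
# Hypothetical helper: rotate the token for tunnel $1 with the reason in $2.
rotate_tunnel_token() {
  local reason escaped
  reason=$2
  # The reason field has maxLength 1024.
  if [ "${#reason}" -gt 1024 ]; then
    echo "reason exceeds 1024 characters" >&2
    return 2
  fi
  # Assumption: no newlines or other control characters in the reason.
  escaped=$(printf '%s' "$reason" | sed 's/\\/\\\\/g; s/"/\\"/g')
  # -d makes curl send a POST request.
  curl -sS --fail \
      "https://api.anthropic.com/v1/organizations/tunnels/$1/rotate_token" \
      -H 'Content-Type: application/json' \
      -H 'anthropic-version: 2026-10-21' \
      -H 'anthropic-beta: mcp-tunnels-2026-05-19' \
      -H "Authorization: Bearer $ANTHROPIC_API_KEY" \
      -d "{\"reason\": \"$escaped\"}"
}
```

The output includes the new token. Distribute it to each connector before that connector restarts, since the old value is no longer valid for new connections.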

## Domain types

### Beta Organization Tunnel

- `BetaOrganizationTunnel object`

  - `type: "tunnel"`

    Object type. Always `tunnel` for Tunnels.

    default: tunnel

  - `id: string`

    ID of the Tunnel.

  - `archived_at: string or null`

    RFC 3339 datetime string indicating when the Tunnel was archived, or
    `null` if it is not archived.

    format: date-time

  - `created_at: string`

    RFC 3339 datetime string indicating when the Tunnel was created.

    format: date-time

  - `display_name: string or null`

    Human-readable name for the Tunnel (1–255 characters), or `null` if unset or
    withheld.

  - `domain: string`

    Anthropic-assigned hostname for the Tunnel. MCP server URLs whose host is a
    subdomain of this value are routed through the Tunnel. Globally unique and
    never reused, even after the Tunnel is archived.

  - `workspace_id: string or null`

    ID of the Workspace this Tunnel belongs to. May be `null` for a Tunnel in
    the default Workspace. A Tunnel never moves to another Workspace.

### Beta Organization Tunnel Token

- `BetaOrganizationTunnelToken object`

  - `type: "tunnel_token"`

    Object type. Always `tunnel_token` for Tunnel Tokens.

    default: tunnel_token

  - `id: string`

    Stable identifier for the current token value. Changes when the token is
    rotated.

  - `tunnel_token: string`

    The tunnel's connection token.
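
Because `id` changes when the token is rotated, comparing it with a previously saved `id` detects rotation without storing or comparing the secret itself. This is a minimal sketch: the `token_rotated` function and its exit codes are hypothetical, and it assumes the input is a single token object.

```bash
# Hypothetical helper: read a token object on stdin and compare its id to $1.
# Exit codes (illustrative): 0 rotated, 1 unchanged, 2 no id found.
token_rotated() {
  local current
  # Assumption: stdin holds one token object, so "id" occurs once.
  current=$(tr -d '\n' |
    sed -n 's/.*"id"[[:space:]]*:[[:space:]]*"\([^"]*\)".*/\1/p')
  [ -n "$current" ] || return 2
  [ "$current" != "$1" ]
}
```

Pipe a Reveal Tunnel Token response into the function and pass the saved `id` as the argument.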

## Tunnel Certificates

### Create Tunnel Certificate

**POST** `/v1/organizations/tunnels/{tunnel_id}/certificates`

**Deprecated.** This Admin API endpoint is superseded by `/v1/tunnels` on the Claude API and will be removed after a migration window. New integrations should use [`/v1/tunnels`](https://platform.claude.com/docs/en/api/beta/tunnels?sdk=http) with the `anthropic-beta: mcp-tunnels-2026-06-22` header and a WIF token carrying the `workspace:manage_tunnels` scope. Existing integrations continue to work with the `mcp-tunnels-2026-05-19` header and `org:manage_tunnels` scope during the migration window.

Register a public CA certificate for the tunnel.

Anthropic verifies the gateway's server certificate against this CA
when it terminates the inner TLS session. The `ca_certificate_pem` value
must contain exactly one X.509 certificate and no private-key material.
A tunnel holds at most two non-archived certificates.

#### Path parameters

- `tunnel_id: string`

  ID of the Tunnel.

#### Headers

- `"anthropic-version": optional string`

  The version of the Claude API you want to use.

  Read more about [versioning and our version history](https://platform.claude.com/docs/en/api/versioning?sdk=http).

- `"anthropic-beta": array of AnthropicBeta`

  This endpoint is in beta: requests must send `mcp-tunnels-2026-05-19` in this header.

  - `string`

  - `"computer-use-2024-10-22"`

  - `"computer-use-2025-01-24"`

  - `"output-128k-2025-02-19"`

  - `"mcp-client-2025-04-04"`

  - `"mcp-client-2025-11-20"`

  - `"dev-full-thinking-2025-05-14"`

  - `"interleaved-thinking-2025-05-14"`

  - `"code-execution-2025-05-22"`

  - `"context-1m-2025-08-07"`

  - `"context-management-2025-06-27"`

  - `"model-context-window-exceeded-2025-08-26"`

  - `"fast-mode-2026-02-01"`

  - `"output-300k-2026-03-24"`

  - `"user-profiles-2026-03-24"`

  - `"user-profiles-2026-08-18"`

  - `"user-profiles-2026-09-04"`

  - `"advisor-tool-2026-03-01"`

  - `"managed-agents-2026-04-01"`

  - `"dreaming-2026-04-21"`

  - `"thinking-token-count-2026-05-13"`

  - `"server-side-fallback-2026-06-01"`

  - `"server-side-fallback-2026-07-01"`

  - `"fallback-credit-2026-06-01"`

  - `"fallback-credit-2026-07-01"`

  - `"agent-memory-2026-07-22"`

  - `"mid-conversation-tool-changes-2026-07-01"`

  - `"compact-2026-01-12"`

  - `"computer-use-2025-11-24"`

  - `"mcp-tunnels-2026-06-22"`

  - `"structured-outputs-2025-11-13"`

  - `"task-budgets-2026-03-13"`

  - `"thinking-display-updates-2026-08-18"`

  - `"mid-conversation-output-config-2026-07-01"`

  - `"thinking-binding-controls-2026-08-01"`

  - `"mid-conversation-system-clear-at-2026-08-21"`

  - `"compact-2026-09-04"`

  - `"inline-tools-2026-09-15"`

  - `"mcp-client-2026-09-15"`

  - `"ce-plugins-2026-09-01"`

  - `"spend-limit-reads-2026-09-26"`

  - `"telemetry-destinations-2026-08-11"`

  - `"webhooks-2026-10-07"`

  - `"admin-user-sign-out-2026-10-08"`

  - `"message-threads-2026-08-12"`

  - `"analytics-usage-cost-2026-08-24"`

  - `"experimental-claude-tag-2026-10-21"`

  - `"admin-ip-allowlist-2026-10-22"`

  - `"ce-claude-code-managed-settings-2026-10-06"`

  - `"ce-connectors-2026-09-16"`

  - `"ce-project-tags-2026-10-09"`

  - `"efs-2026-10-01"`

  - `"google-managed-data-controls-2026-09-01"`

  - `"mcp-client-2026-11-21"`

  - `"platform-efs-attestation-2026-11-05"`

  - `"resumption-2026-10-08"`

  - `"thinking-display-titles-2026-12-01"`

  - `"user-profiles-billing-2026-10-01"`

#### Body parameters

- `ca_certificate_pem: string`

  PEM-encoded X.509 CA certificate. Must contain exactly one certificate and
  no private-key material.

  maxLength: 8192
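
The constraints on `ca_certificate_pem` can be checked locally before upload, which also guards against sending a private key by mistake. This is a minimal sketch: the `check_ca_pem` function is hypothetical, it treats the 8192 limit as bytes (equal to characters for ASCII PEM), and it does not verify that the content is a valid CA certificate.

```bash
# Hypothetical helper: check the PEM file in $1 against the documented limits.
check_ca_pem() {
  local certs size
  [ -r "$1" ] || { echo "cannot read $1" >&2; return 1; }
  # grep -c exits nonzero when it finds no matches, so tolerate that case.
  certs=$(grep -c -- '-----BEGIN CERTIFICATE-----' "$1" || true)
  if [ "$certs" -ne 1 ]; then
    echo "expected exactly one certificate, found $certs" >&2
    return 1
  fi
  # Matches labels such as PRIVATE KEY, RSA PRIVATE KEY, and EC PRIVATE KEY.
  if grep -q 'PRIVATE KEY' "$1"; then
    echo "file contains private-key material" >&2
    return 1
  fi
  # Assumption: the file is ASCII, so bytes equal characters.
  size=$(wc -c < "$1" | tr -d ' ')
  if [ "$size" -gt 8192 ]; then
    echo "file exceeds 8192 characters" >&2
    return 1
  fi
}
```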

#### Returns

- `BetaOrganizationTunnelCertificate object`

  - `type: "tunnel_certificate"`

    Object type. Always `tunnel_certificate` for Tunnel Certificates.

    default: tunnel_certificate

  - `id: string`

    ID of the Tunnel Certificate.

  - `archived_at: string or null`

    RFC 3339 datetime string indicating when the certificate was archived, or
    `null` if it is not archived.

    format: date-time

  - `created_at: string`

    RFC 3339 datetime string indicating when the certificate was registered.

    format: date-time

  - `expires_at: string or null`

    RFC 3339 datetime string indicating when the certificate expires, or
    `null` if it does not expire.

    format: date-time

  - `fingerprint: string`

    The certificate's SHA-256 fingerprint, as a lowercase hex string.

  - `tunnel_id: string`

    ID of the Tunnel this certificate is registered against.
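
To confirm that the registered certificate is the one you uploaded, you can compute a fingerprint locally and compare it with the returned `fingerprint`. This sketch assumes the fingerprint is the SHA-256 digest of the certificate's DER bytes, which is the common convention but is not stated here. `pem_fingerprint` is a hypothetical helper, and `base64 -d` and `sha256sum` are assumed to be the GNU coreutils versions.

```bash
# Hypothetical helper: prints a lowercase hex SHA-256 digest of a PEM certificate.
# Assumption: the API fingerprints the DER bytes (the base64-decoded PEM body).
pem_fingerprint() {
  sed -n '/-----BEGIN CERTIFICATE-----/,/-----END CERTIFICATE-----/p' "$1" |
    grep -v -e '-----' |   # drop the BEGIN and END lines
    tr -d '\r' |           # tolerate CRLF line endings
    base64 -d |            # recover the DER bytes
    sha256sum |
    cut -d ' ' -f 1        # keep only the hex digest
}
```

On systems without `sha256sum`, `shasum -a 256` produces output in the same shape.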

#### Errors

Any method can also return the general [HTTP errors](https://platform.claude.com/docs/en/api/errors?sdk=http).

Each code below is the value of `error.details.error_code` in the response body.

- `sandbox_egress_restricted` (HTTP status 403)

  The request came from a Claude sandbox with restricted network access, and such sandboxes cannot make this request. Send it from outside the sandbox, or from a sandbox with unrestricted network access.
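
Checking the error code as well as the status lets a script tell this case apart from other 403 responses. The sketch below uses a hypothetical helper, `is_sandbox_egress_error`, and a plain text match on the saved response body; it assumes `error_code` appears only under `error.details`, so a JSON parser would be more robust in production.

```bash
# Hypothetical helper. Arguments: HTTP status code, path to the saved response body.
# Succeeds only for a 403 whose body carries the sandbox_egress_restricted code.
is_sandbox_egress_error() {
  [ "$1" = "403" ] &&
    grep -Eq '"error_code"[[:space:]]*:[[:space:]]*"sandbox_egress_restricted"' "$2"
}
```

To supply both arguments, add `-o body.json -w '%{http_code}'` to the `curl` command (`body.json` is a placeholder file name) and capture its standard output as the status code.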

#### Example

```bash
curl https://api.anthropic.com/v1/organizations/tunnels/$TUNNEL_ID/certificates \
    -H 'Content-Type: application/json' \
    -H 'anthropic-version: 2026-10-21' \
    -H 'anthropic-beta: mcp-tunnels-2026-05-19' \
    -H "Authorization: Bearer $ANTHROPIC_API_KEY" \
    -d '{
          "ca_certificate_pem": "-----BEGIN CERTIFICATE-----\nMIIBexampleEXAMPLEexampleEXAMPLEexampleEXAMPLEexampleEXAMPLEexa\n...illustrative placeholder, not a real certificate...\n-----END CERTIFICATE-----\n"
        }'
```

##### Response (200)

```json
{
  "id": "tcrt_01JmWq4ZxnBvR7tKpY2sLdH9",
  "archived_at": "2024-11-01T23:59:27.427722Z",
  "created_at": "2024-10-30T23:58:27.427722Z",
  "expires_at": "2024-10-30T23:58:27.427722Z",
  "fingerprint": "9f86d081884c7d659a2feaa0c55ad015a3bf4f1b2b0b822cd15d6c15b0f00a08",
  "tunnel_id": "tnl_01Hx9Kp2RtQvMn3sWbYdLcF8",
  "type": "tunnel_certificate"
}
```
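
In practice the certificate usually lives in a file, and its line breaks must be escaped as `\n` inside the JSON string. Here is a minimal sketch, assuming a standard PEM file; `pem_request_body` and `register_certificate` are hypothetical helper names, and the URL and headers are copied from the example request.

```bash
# Hypothetical helper: prints a JSON body wrapping the certificate block of a PEM file.
# PEM lines hold only base64 text and the BEGIN/END markers, so newlines are the
# only characters that need JSON escaping.
pem_request_body() {
  awk '
    BEGIN { printf "{\"ca_certificate_pem\": \"" }
    /-----BEGIN CERTIFICATE-----/ { keep = 1 }
    keep { sub(/\r$/, ""); printf "%s%s", $0, "\\n" }
    /-----END CERTIFICATE-----/ { keep = 0 }
    END { printf "\"}\n" }
  ' "$1"
}

# Hypothetical helper. Arguments: tunnel ID, path to the PEM file.
register_certificate() {
  pem_request_body "$2" |
    curl -sS "https://api.anthropic.com/v1/organizations/tunnels/$1/certificates" \
      -H 'Content-Type: application/json' \
      -H 'anthropic-version: 2026-10-21' \
      -H 'anthropic-beta: mcp-tunnels-2026-05-19' \
      -H "Authorization: Bearer $ANTHROPIC_API_KEY" \
      --data-binary @-
}
```

For example, `register_certificate "$TUNNEL_ID" ca.pem` posts the contents of a placeholder file `ca.pem`. Only lines between the certificate markers are copied, so surrounding text in the file is not sent.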

### List Tunnel Certificates

**GET** `/v1/organizations/tunnels/{tunnel_id}/certificates`

**Deprecated.** This Admin API endpoint is superseded by `/v1/tunnels` on the Claude API and will be removed after a migration window. New integrations should use [`/v1/tunnels`](https://platform.claude.com/docs/en/api/beta/tunnels?sdk=http) with the `anthropic-beta: mcp-tunnels-2026-06-22` header and a WIF token carrying the `workspace:manage_tunnels` scope. Existing integrations continue to work with the `mcp-tunnels-2026-05-19` header and `org:manage_tunnels` scope during the migration window.

List the certificates registered on a tunnel.

Archived certificates are excluded unless `include_archived` is `true`.

#### Path parameters

- `tunnel_id: string`

  ID of the Tunnel.

#### Query parameters

- `include_archived: optional boolean`

  Include archived certificates in the results. Archived certificates are
  excluded by default.

  default: false

- `limit: optional number`

  Maximum number of certificates to return.

  default: 20, minimum: 1, maximum: 1000

- `page: optional string`

  Pagination cursor. A tunnel has at most two active certificates, so this
  list is not paginated and you can omit this parameter.

#### Headers

- `"anthropic-version": optional string`

  The version of the Claude API you want to use.

  Read more about [versioning and our version history](https://platform.claude.com/docs/en/api/versioning?sdk=http).

- `"anthropic-beta": array of AnthropicBeta`

  This endpoint is in beta: requests must send `mcp-tunnels-2026-05-19` in this header.

  - `string`

  - `"computer-use-2024-10-22"`

  - `"computer-use-2025-01-24"`

  - `"output-128k-2025-02-19"`

  - `"mcp-client-2025-04-04"`

  - `"mcp-client-2025-11-20"`

  - `"dev-full-thinking-2025-05-14"`

  - `"interleaved-thinking-2025-05-14"`

  - `"code-execution-2025-05-22"`

  - `"context-1m-2025-08-07"`

  - `"context-management-2025-06-27"`

  - `"model-context-window-exceeded-2025-08-26"`

  - `"fast-mode-2026-02-01"`

  - `"output-300k-2026-03-24"`

  - `"user-profiles-2026-03-24"`

  - `"user-profiles-2026-08-18"`

  - `"user-profiles-2026-09-04"`

  - `"advisor-tool-2026-03-01"`

  - `"managed-agents-2026-04-01"`

  - `"dreaming-2026-04-21"`

  - `"thinking-token-count-2026-05-13"`

  - `"server-side-fallback-2026-06-01"`

  - `"server-side-fallback-2026-07-01"`

  - `"fallback-credit-2026-06-01"`

  - `"fallback-credit-2026-07-01"`

  - `"agent-memory-2026-07-22"`

  - `"mid-conversation-tool-changes-2026-07-01"`

  - `"compact-2026-01-12"`

  - `"computer-use-2025-11-24"`

  - `"mcp-tunnels-2026-06-22"`

  - `"structured-outputs-2025-11-13"`

  - `"task-budgets-2026-03-13"`

  - `"thinking-display-updates-2026-08-18"`

  - `"mid-conversation-output-config-2026-07-01"`

  - `"thinking-binding-controls-2026-08-01"`

  - `"mid-conversation-system-clear-at-2026-08-21"`

  - `"compact-2026-09-04"`

  - `"inline-tools-2026-09-15"`

  - `"mcp-client-2026-09-15"`

  - `"ce-plugins-2026-09-01"`

  - `"spend-limit-reads-2026-09-26"`

  - `"telemetry-destinations-2026-08-11"`

  - `"webhooks-2026-10-07"`

  - `"admin-user-sign-out-2026-10-08"`

  - `"message-threads-2026-08-12"`

  - `"analytics-usage-cost-2026-08-24"`

  - `"experimental-claude-tag-2026-10-21"`

  - `"admin-ip-allowlist-2026-10-22"`

  - `"ce-claude-code-managed-settings-2026-10-06"`

  - `"ce-connectors-2026-09-16"`

  - `"ce-project-tags-2026-10-09"`

  - `"efs-2026-10-01"`

  - `"google-managed-data-controls-2026-09-01"`

  - `"mcp-client-2026-11-21"`

  - `"platform-efs-attestation-2026-11-05"`

  - `"resumption-2026-10-08"`

  - `"thinking-display-titles-2026-12-01"`

  - `"user-profiles-billing-2026-10-01"`

#### Returns

- `data: array of BetaOrganizationTunnelCertificate`

  - `type: "tunnel_certificate"`

    Object type. Always `tunnel_certificate` for Tunnel Certificates.

    default: tunnel_certificate

  - `id: string`

    ID of the Tunnel Certificate.

  - `archived_at: string or null`

    RFC 3339 datetime string indicating when the certificate was archived, or
    `null` if it is not archived.

    format: date-time

  - `created_at: string`

    RFC 3339 datetime string indicating when the certificate was registered.

    format: date-time

  - `expires_at: string or null`

    RFC 3339 datetime string indicating when the certificate expires, or
    `null` if it does not expire.

    format: date-time

  - `fingerprint: string`

    The certificate's SHA-256 fingerprint, as a lowercase hex string.

  - `tunnel_id: string`

    ID of the Tunnel this certificate is registered against.

- `next_page: string or null`

  Opaque cursor for the next page, or `null` if there are no more results.

#### Errors

Any method can also return the general [HTTP errors](https://platform.claude.com/docs/en/api/errors?sdk=http).

Each code below is the value of `error.details.error_code` in the response body.

- `sandbox_egress_restricted` (HTTP status 403)

  The request came from a Claude sandbox with restricted network access, and such sandboxes cannot make this request. Send it from outside the sandbox, or from a sandbox with unrestricted network access.

#### Example

```bash
curl https://api.anthropic.com/v1/organizations/tunnels/$TUNNEL_ID/certificates \
    -H 'anthropic-version: 2026-10-21' \
    -H 'anthropic-beta: mcp-tunnels-2026-05-19' \
    -H "Authorization: Bearer $ANTHROPIC_API_KEY"
```

##### Response (200)

```json
{
  "data": [
    {
      "id": "tcrt_01JmWq4ZxnBvR7tKpY2sLdH9",
      "archived_at": "2024-11-01T23:59:27.427722Z",
      "created_at": "2024-10-30T23:58:27.427722Z",
      "expires_at": "2024-10-30T23:58:27.427722Z",
      "fingerprint": "9f86d081884c7d659a2feaa0c55ad015a3bf4f1b2b0b822cd15d6c15b0f00a08",
      "tunnel_id": "tnl_01Hx9Kp2RtQvMn3sWbYdLcF8",
      "type": "tunnel_certificate"
    }
  ],
  "next_page": "page_MjAyNS0wNS0xNFQwMDowMDowMFo="
}
```
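
Because a tunnel has at most two active certificates, it can help to count them before registering another. This sketch lists all certificates with `include_archived=true` and counts the entries whose `archived_at` is `null`, assuming that "active" means "not archived". Both function names are hypothetical, and the count uses a text match rather than a JSON parser.

```bash
# Hypothetical helper: lists a tunnel's certificates, archived ones included.
list_all_certificates() {
  curl -sS "https://api.anthropic.com/v1/organizations/tunnels/$1/certificates?include_archived=true" \
    -H 'anthropic-version: 2026-10-21' \
    -H 'anthropic-beta: mcp-tunnels-2026-05-19' \
    -H "Authorization: Bearer $ANTHROPIC_API_KEY"
}

# Hypothetical helper: reads a list response on stdin and prints how many
# entries have a null archived_at. Assumption: active means not archived.
count_active() {
  awk '{ n += gsub(/"archived_at"[ \t]*:[ \t]*null/, "") } END { print n + 0 }'
}
```

For example, `list_all_certificates "$TUNNEL_ID" | count_active` prints the number of non-archived certificates on the tunnel.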

### Get Tunnel Certificate

**GET** `/v1/organizations/tunnels/{tunnel_id}/certificates/{certificate_id}`

**Deprecated.** This Admin API endpoint is superseded by `/v1/tunnels` on the Claude API and will be removed after a migration window. New integrations should use [`/v1/tunnels`](https://platform.claude.com/docs/en/api/beta/tunnels?sdk=http) with the `anthropic-beta: mcp-tunnels-2026-06-22` header and a WIF token carrying the `workspace:manage_tunnels` scope. Existing integrations continue to work with the `mcp-tunnels-2026-05-19` header and `org:manage_tunnels` scope during the migration window.

Retrieve one of a tunnel's registered certificates by its certificate ID.

#### Path parameters

- `tunnel_id: string`

  ID of the Tunnel.

- `certificate_id: string`

  ID of the Tunnel Certificate.

#### Headers

- `"anthropic-version": optional string`

  The version of the Claude API you want to use.

  Read more about [versioning and our version history](https://platform.claude.com/docs/en/api/versioning?sdk=http).

- `"anthropic-beta": array of AnthropicBeta`

  This endpoint is in beta: requests must send `mcp-tunnels-2026-05-19` in this header.

  - `string`

  - `"computer-use-2024-10-22"`

  - `"computer-use-2025-01-24"`

  - `"output-128k-2025-02-19"`

  - `"mcp-client-2025-04-04"`

  - `"mcp-client-2025-11-20"`

  - `"dev-full-thinking-2025-05-14"`

  - `"interleaved-thinking-2025-05-14"`

  - `"code-execution-2025-05-22"`

  - `"context-1m-2025-08-07"`

  - `"context-management-2025-06-27"`

  - `"model-context-window-exceeded-2025-08-26"`

  - `"fast-mode-2026-02-01"`

  - `"output-300k-2026-03-24"`

  - `"user-profiles-2026-03-24"`

  - `"user-profiles-2026-08-18"`

  - `"user-profiles-2026-09-04"`

  - `"advisor-tool-2026-03-01"`

  - `"managed-agents-2026-04-01"`

  - `"dreaming-2026-04-21"`

  - `"thinking-token-count-2026-05-13"`

  - `"server-side-fallback-2026-06-01"`

  - `"server-side-fallback-2026-07-01"`

  - `"fallback-credit-2026-06-01"`

  - `"fallback-credit-2026-07-01"`

  - `"agent-memory-2026-07-22"`

  - `"mid-conversation-tool-changes-2026-07-01"`

  - `"compact-2026-01-12"`

  - `"computer-use-2025-11-24"`

  - `"mcp-tunnels-2026-06-22"`

  - `"structured-outputs-2025-11-13"`

  - `"task-budgets-2026-03-13"`

  - `"thinking-display-updates-2026-08-18"`

  - `"mid-conversation-output-config-2026-07-01"`

  - `"thinking-binding-controls-2026-08-01"`

  - `"mid-conversation-system-clear-at-2026-08-21"`

  - `"compact-2026-09-04"`

  - `"inline-tools-2026-09-15"`

  - `"mcp-client-2026-09-15"`

  - `"ce-plugins-2026-09-01"`

  - `"spend-limit-reads-2026-09-26"`

  - `"telemetry-destinations-2026-08-11"`

  - `"webhooks-2026-10-07"`

  - `"admin-user-sign-out-2026-10-08"`

  - `"message-threads-2026-08-12"`

  - `"analytics-usage-cost-2026-08-24"`

  - `"experimental-claude-tag-2026-10-21"`

  - `"admin-ip-allowlist-2026-10-22"`

  - `"ce-claude-code-managed-settings-2026-10-06"`

  - `"ce-connectors-2026-09-16"`

  - `"ce-project-tags-2026-10-09"`

  - `"efs-2026-10-01"`

  - `"google-managed-data-controls-2026-09-01"`

  - `"mcp-client-2026-11-21"`

  - `"platform-efs-attestation-2026-11-05"`

  - `"resumption-2026-10-08"`

  - `"thinking-display-titles-2026-12-01"`

  - `"user-profiles-billing-2026-10-01"`

#### Returns

- `BetaOrganizationTunnelCertificate object`

  - `type: "tunnel_certificate"`

    Object type. Always `tunnel_certificate` for Tunnel Certificates.

    default: tunnel_certificate

  - `id: string`

    ID of the Tunnel Certificate.

  - `archived_at: string or null`

    RFC 3339 datetime string indicating when the certificate was archived, or
    `null` if it is not archived.

    format: date-time

  - `created_at: string`

    RFC 3339 datetime string indicating when the certificate was registered.

    format: date-time

  - `expires_at: string or null`

    RFC 3339 datetime string indicating when the certificate expires, or
    `null` if it does not expire.

    format: date-time

  - `fingerprint: string`

    The certificate's SHA-256 fingerprint, as a lowercase hex string.

  - `tunnel_id: string`

    ID of the Tunnel this certificate is registered against.

#### Errors

Any method can also return the general [HTTP errors](https://platform.claude.com/docs/en/api/errors?sdk=http).

Each code below is the value of `error.details.error_code` in the response body.

- `sandbox_egress_restricted` (HTTP status 403)

  The request came from a Claude sandbox with restricted network access, and such sandboxes cannot make this request. Send it from outside the sandbox, or from a sandbox with unrestricted network access.

#### Example

```bash
curl https://api.anthropic.com/v1/organizations/tunnels/$TUNNEL_ID/certificates/$CERTIFICATE_ID \
    -H 'anthropic-version: 2026-10-21' \
    -H 'anthropic-beta: mcp-tunnels-2026-05-19' \
    -H "Authorization: Bearer $ANTHROPIC_API_KEY"
```

##### Response (200)

```json
{
  "id": "tcrt_01JmWq4ZxnBvR7tKpY2sLdH9",
  "archived_at": "2024-11-01T23:59:27.427722Z",
  "created_at": "2024-10-30T23:58:27.427722Z",
  "expires_at": "2024-10-30T23:58:27.427722Z",
  "fingerprint": "9f86d081884c7d659a2feaa0c55ad015a3bf4f1b2b0b822cd15d6c15b0f00a08",
  "tunnel_id": "tnl_01Hx9Kp2RtQvMn3sWbYdLcF8",
  "type": "tunnel_certificate"
}
```
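
The response has no status field, but one can be derived from `archived_at` and `expires_at`. This is a sketch under stated assumptions: `certificate_state` and its three labels are hypothetical, timestamps are assumed to be in UTC with a `Z` suffix as in the example response, and a JSON `null` is passed as the literal string `null`.

```bash
# Hypothetical helper. Arguments: archived_at, expires_at, optional current time.
# Prints one of the illustrative labels: archived, expired, current.
certificate_state() {
  archived_at=$1
  expires_at=$2
  now=${3:-$(date -u +%Y-%m-%dT%H:%M:%SZ)}

  if [ "$archived_at" != "null" ]; then
    echo archived
  elif [ "$expires_at" != "null" ] &&
    # Assumption: both values are UTC, so comparing the first 19 characters
    # (YYYY-MM-DDTHH:MM:SS) as strings orders them chronologically.
    awk -v e="$expires_at" -v n="$now" \
      'BEGIN { exit !(substr(e, 1, 19) <= substr(n, 1, 19)) }'; then
    echo expired
  else
    echo current
  fi
}
```

The archive check comes first because an archived certificate is no longer trusted regardless of its expiry date.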

### Archive Tunnel Certificate

**POST** `/v1/organizations/tunnels/{tunnel_id}/certificates/{certificate_id}/archive`

**Deprecated.** This Admin API endpoint is superseded by `/v1/tunnels` on the Claude API and will be removed after a migration window. New integrations should use [`/v1/tunnels`](https://platform.claude.com/docs/en/api/beta/tunnels?sdk=http) with the `anthropic-beta: mcp-tunnels-2026-06-22` header and a WIF token carrying the `workspace:manage_tunnels` scope. Existing integrations continue to work with the `mcp-tunnels-2026-05-19` header and `org:manage_tunnels` scope during the migration window.

Archive a certificate, removing it from the set Anthropic trusts for this tunnel.

The certificate record is retained. You can archive the last non-archived
certificate, but the tunnel then rejects MCP traffic until a new certificate
is added.
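
To avoid leaving a tunnel with no trusted certificate, one approach is to register the replacement first and archive the old certificate only if that succeeds. This is a minimal sketch, not an official rotation procedure: `tunnel_post` and `rotate_certificate` are hypothetical helpers, the tunnel is assumed to have only one active certificate (so a slot is free), and the body file is assumed to hold a JSON object with `ca_certificate_pem`.

```bash
# Hypothetical helper: POSTs to a path under /v1/organizations/tunnels/.
# --fail makes curl exit non-zero on HTTP error statuses.
tunnel_post() {
  subpath=$1
  shift
  curl -sS --fail -X POST "https://api.anthropic.com/v1/organizations/tunnels/$subpath" \
    -H 'anthropic-version: 2026-10-21' \
    -H 'anthropic-beta: mcp-tunnels-2026-05-19' \
    -H "Authorization: Bearer $ANTHROPIC_API_KEY" \
    "$@"
}

# Hypothetical helper. Arguments: tunnel ID, old certificate ID, JSON body file.
# Assumption: the tunnel currently has one active certificate.
rotate_certificate() {
  # Register the new certificate; stop without archiving if this fails.
  tunnel_post "$1/certificates" \
    -H 'Content-Type: application/json' --data-binary "@$3" || return 1

  # Archive the old certificate only after the new one is registered.
  tunnel_post "$1/certificates/$2/archive" -H 'Content-Length: 0'
}
```

In a real rollout you would likely pause between the two steps until your side of the tunnel is using the new certificate.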

#### Path parameters

- `tunnel_id: string`

  ID of the Tunnel.

- `certificate_id: string`

  ID of the Tunnel Certificate.

#### Headers

- `"anthropic-version": optional string`

  The version of the Claude API you want to use.

  Read more about [versioning and our version history](https://platform.claude.com/docs/en/api/versioning?sdk=http).

- `"anthropic-beta": array of AnthropicBeta`

  This endpoint is in beta: requests must send `mcp-tunnels-2026-05-19` in this header.

  - `string`

  - `"computer-use-2024-10-22"`

  - `"computer-use-2025-01-24"`

  - `"output-128k-2025-02-19"`

  - `"mcp-client-2025-04-04"`

  - `"mcp-client-2025-11-20"`

  - `"dev-full-thinking-2025-05-14"`

  - `"interleaved-thinking-2025-05-14"`

  - `"code-execution-2025-05-22"`

  - `"context-1m-2025-08-07"`

  - `"context-management-2025-06-27"`

  - `"model-context-window-exceeded-2025-08-26"`

  - `"fast-mode-2026-02-01"`

  - `"output-300k-2026-03-24"`

  - `"user-profiles-2026-03-24"`

  - `"user-profiles-2026-08-18"`

  - `"user-profiles-2026-09-04"`

  - `"advisor-tool-2026-03-01"`

  - `"managed-agents-2026-04-01"`

  - `"dreaming-2026-04-21"`

  - `"thinking-token-count-2026-05-13"`

  - `"server-side-fallback-2026-06-01"`

  - `"server-side-fallback-2026-07-01"`

  - `"fallback-credit-2026-06-01"`

  - `"fallback-credit-2026-07-01"`

  - `"agent-memory-2026-07-22"`

  - `"mid-conversation-tool-changes-2026-07-01"`

  - `"compact-2026-01-12"`

  - `"computer-use-2025-11-24"`

  - `"mcp-tunnels-2026-06-22"`

  - `"structured-outputs-2025-11-13"`

  - `"task-budgets-2026-03-13"`

  - `"thinking-display-updates-2026-08-18"`

  - `"mid-conversation-output-config-2026-07-01"`

  - `"thinking-binding-controls-2026-08-01"`

  - `"mid-conversation-system-clear-at-2026-08-21"`

  - `"compact-2026-09-04"`

  - `"inline-tools-2026-09-15"`

  - `"mcp-client-2026-09-15"`

  - `"ce-plugins-2026-09-01"`

  - `"spend-limit-reads-2026-09-26"`

  - `"telemetry-destinations-2026-08-11"`

  - `"webhooks-2026-10-07"`

  - `"admin-user-sign-out-2026-10-08"`

  - `"message-threads-2026-08-12"`

  - `"analytics-usage-cost-2026-08-24"`

  - `"experimental-claude-tag-2026-10-21"`

  - `"admin-ip-allowlist-2026-10-22"`

  - `"ce-claude-code-managed-settings-2026-10-06"`

  - `"ce-connectors-2026-09-16"`

  - `"ce-project-tags-2026-10-09"`

  - `"efs-2026-10-01"`

  - `"google-managed-data-controls-2026-09-01"`

  - `"mcp-client-2026-11-21"`

  - `"platform-efs-attestation-2026-11-05"`

  - `"resumption-2026-10-08"`

  - `"thinking-display-titles-2026-12-01"`

  - `"user-profiles-billing-2026-10-01"`

#### Returns

- `BetaOrganizationTunnelCertificate object`

  - `type: "tunnel_certificate"`

    Object type. Always `tunnel_certificate` for Tunnel Certificates.

    default: tunnel_certificate

  - `id: string`

    ID of the Tunnel Certificate.

  - `archived_at: string or null`

    RFC 3339 datetime string indicating when the certificate was archived, or
    `null` if it is not archived.

    format: date-time

  - `created_at: string`

    RFC 3339 datetime string indicating when the certificate was registered.

    format: date-time

  - `expires_at: string or null`

    RFC 3339 datetime string indicating when the certificate expires, or
    `null` if it does not expire.

    format: date-time

  - `fingerprint: string`

    The certificate's SHA-256 fingerprint, as a lowercase hex string.

  - `tunnel_id: string`

    ID of the Tunnel this certificate is registered against.

#### Errors

Any method can also return the general [HTTP errors](https://platform.claude.com/docs/en/api/errors?sdk=http).

Each code below is the value of `error.details.error_code` in the response body.

- `sandbox_egress_restricted` (HTTP status 403)

  The request came from a Claude sandbox with restricted network access, and such sandboxes cannot make this request. Send it from outside the sandbox, or from a sandbox with unrestricted network access.

#### Example

```bash
curl https://api.anthropic.com/v1/organizations/tunnels/$TUNNEL_ID/certificates/$CERTIFICATE_ID/archive \
    -X POST \
    -H 'Content-Length: 0' \
    -H 'anthropic-version: 2026-10-21' \
    -H 'anthropic-beta: mcp-tunnels-2026-05-19' \
    -H "Authorization: Bearer $ANTHROPIC_API_KEY"
```

##### Response (200)

```json
{
  "id": "tcrt_01JmWq4ZxnBvR7tKpY2sLdH9",
  "archived_at": "2024-11-01T23:59:27.427722Z",
  "created_at": "2024-10-30T23:58:27.427722Z",
  "expires_at": "2024-10-30T23:58:27.427722Z",
  "fingerprint": "9f86d081884c7d659a2feaa0c55ad015a3bf4f1b2b0b822cd15d6c15b0f00a08",
  "tunnel_id": "tnl_01Hx9Kp2RtQvMn3sWbYdLcF8",
  "type": "tunnel_certificate"
}
```