---
title: Members
url: https://platform.claude.com/docs/en/api/beta/organization/workspaces/members
---

# Members

## List Workspace Members

**GET** `/v1/organizations/workspaces/{workspace_id}/members`

Returns a paginated list of the members of a Workspace.

### Path parameters

- `workspace_id: string`

  ID of the Workspace.

### Query parameters

- `after_id: optional string`

  ID of the object to use as a cursor for pagination. When provided, returns the page of results immediately after this object.

- `before_id: optional string`

  ID of the object to use as a cursor for pagination. When provided, returns the page of results immediately before this object.

- `limit: optional number`

  Number of items to return per page.

  Defaults to `20`. Ranges from `1` to `1000`.

  default: 20, minimum: 1, maximum: 1000
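
To see how these parameters combine into a request URL, here is a minimal sketch. The helper name `members_url` is hypothetical, and the sketch assumes that IDs are URL-safe and that a request sends at most one cursor.

```bash
# Hypothetical helper, not part of the API.
# Usage: members_url WORKSPACE_ID [LIMIT] [after_id|before_id CURSOR_ID]
members_url() {
  local workspace_id="$1" limit="${2:-20}" cursor_name="${3:-}" cursor_id="${4:-}"
  local url

  # Reject non-numeric values and anything outside the documented range 1..1000.
  if ! [ "$limit" -ge 1 ] 2>/dev/null || ! [ "$limit" -le 1000 ] 2>/dev/null; then
    echo "limit must be an integer from 1 to 1000" >&2
    return 1
  fi

  url="https://api.anthropic.com/v1/organizations/workspaces/${workspace_id}/members?limit=${limit}"

  # Assumption: IDs need no percent-encoding and only one cursor is sent.
  case "$cursor_name" in
    '') ;;
    after_id|before_id) url="${url}&${cursor_name}=${cursor_id}" ;;
    *) echo "cursor must be after_id or before_id" >&2; return 1 ;;
  esac

  printf '%s\n' "$url"
}
```

Quote the result when passing it to `curl`, because an unquoted `&` or `?` is special to the shell.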

### Headers

- `"anthropic-version": optional string`

  The version of the Claude API you want to use.

  See [versioning and version history](https://platform.claude.com/docs/en/api/versioning?sdk=http) for details.

### Returns

- `data: array of BetaWorkspaceMember`

  - `type: "workspace_member"`

    Object type.

    For Workspace Members, this is always `"workspace_member"`.

    default: workspace_member

  - `user_id: string`

    ID of the User.

  - `workspace_id: string`

    ID of the Workspace.

  - `workspace_role: BetaWorkspaceRole`

    Role of the Workspace Member.

    - `"workspace_admin"`

    - `"workspace_billing"`

    - `"workspace_developer"`

    - `"workspace_restricted_developer"`

    - `"workspace_user"`

- `first_id: string or null`

  First ID in the `data` list. Can be used as the `before_id` for the previous page.

- `has_more: boolean`

  Indicates whether more results exist in the requested page direction.

- `last_id: string or null`

  Last ID in the `data` list. Can be used as the `after_id` for the next page.

### Example

```bash
curl "https://api.anthropic.com/v1/organizations/workspaces/$WORKSPACE_ID/members" \
    -H 'anthropic-version: 2026-10-21' \
    -H "Authorization: Bearer $ANTHROPIC_API_KEY"
```

#### Response (200)

```json
{
  "data": [
    {
      "type": "workspace_member",
      "user_id": "user_01WxYzAbCdEfGhJkMnPqRsTu",
      "workspace_id": "wrkspc_01AbCdEfGhJkLmNpQrStUvWx",
      "workspace_role": "workspace_admin"
    }
  ],
  "first_id": "first_id",
  "has_more": true,
  "last_id": "last_id"
}
```
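
A single call returns one page. One way to collect every member is to pass each page's `last_id` as the next `after_id` until `has_more` is `false`. The sketch below does this; `list_all_member_ids` is a hypothetical name, and the `grep`/`sed` extraction assumes the response has the shape shown above.

```bash
# Hypothetical helper: print the user_id of every member, one per line.
# Usage: list_all_member_ids WORKSPACE_ID
list_all_member_ids() {
  local base="https://api.anthropic.com/v1/organizations/workspaces/$1/members?limit=1000"
  local url="$base"
  local page last_id

  while :; do
    # --fail makes curl exit non-zero on HTTP 4xx and 5xx responses.
    page=$(curl -sS --fail "$url" \
      -H 'anthropic-version: 2026-10-21' \
      -H "Authorization: Bearer $ANTHROPIC_API_KEY") || return 1

    # Assumption: values contain no escaped quotes, so text matching is enough.
    printf '%s\n' "$page" | grep -o '"user_id": *"[^"]*"' | cut -d'"' -f4

    # Stop when the server reports no further results.
    printf '%s\n' "$page" | grep -q '"has_more": *true' || break

    # last_id can be null; an empty match also ends the loop.
    last_id=$(printf '%s\n' "$page" | sed -n 's/.*"last_id": *"\([^"]*\)".*/\1/p')
    [ -n "$last_id" ] || break
    url="${base}&after_id=${last_id}"
  done
}
```

Call it as `list_all_member_ids "$WORKSPACE_ID"`. Using the maximum `limit` keeps the number of requests low. A real JSON parser such as `jq` is more robust than text matching for production scripts.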

## Create Workspace Member

**POST** `/v1/organizations/workspaces/{workspace_id}/members`

Adds a User to a Workspace with the specified role.

### Path parameters

- `workspace_id: string`

  ID of the Workspace.

### Headers

- `"anthropic-version": optional string`

  The version of the Claude API you want to use.

  See [versioning and version history](https://platform.claude.com/docs/en/api/versioning?sdk=http) for details.

### Body parameters

- `user_id: string`

  ID of the User.

- `workspace_role: BetaNoBillingWorkspaceRole`

  Role of the new Workspace Member. Cannot be `workspace_billing`.

  - `"workspace_admin"`

  - `"workspace_developer"`

  - `"workspace_restricted_developer"`

  - `"workspace_user"`
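
Because `workspace_billing` is not accepted here, a client may want to check the role before sending the request. This is a small sketch with a hypothetical `create_member_body` helper; it assumes user IDs contain no characters that need JSON escaping.

```bash
# Hypothetical helper: print the JSON body for a create request.
# Usage: create_member_body USER_ID ROLE
create_member_body() {
  # Accept only the four BetaNoBillingWorkspaceRole values.
  case "$2" in
    workspace_admin|workspace_developer|workspace_restricted_developer|workspace_user) ;;
    *) echo "role not allowed on create: $2" >&2; return 1 ;;
  esac

  # Assumption: the user ID needs no JSON escaping.
  printf '{"user_id":"%s","workspace_role":"%s"}\n' "$1" "$2"
}

create_member_body user_01WxYzAbCdEfGhJkMnPqRsTu workspace_user
# prints {"user_id":"user_01WxYzAbCdEfGhJkMnPqRsTu","workspace_role":"workspace_user"}
```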

### Returns

- `BetaWorkspaceMember object`

  - `type: "workspace_member"`

    Object type.

    For Workspace Members, this is always `"workspace_member"`.

    default: workspace_member

  - `user_id: string`

    ID of the User.

  - `workspace_id: string`

    ID of the Workspace.

  - `workspace_role: BetaWorkspaceRole`

    Role of the Workspace Member.

    - `"workspace_admin"`

    - `"workspace_billing"`

    - `"workspace_developer"`

    - `"workspace_restricted_developer"`

    - `"workspace_user"`

### Errors

Any method can also return the general [HTTP errors](https://platform.claude.com/docs/en/api/errors?sdk=http).

Each code below is the value of `error.details.error_code` in the response body.

- `workspace_member_limit_exceeded` (HTTP status 400)

  The Workspace has reached the member limit that Anthropic set for it.

- `sandbox_egress_restricted` (HTTP status 403)

  The request came from a Claude sandbox with restricted network access, and such sandboxes cannot call this endpoint. Send the request from outside the sandbox, or from a sandbox with unrestricted network access.
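
A script can branch on these codes instead of on the HTTP status alone. The following is a rough sketch: `explain_error` and its messages are hypothetical, and the sample body is an assumed, trimmed error response that contains only the `error.details.error_code` path.

```bash
# Hypothetical helper: read an error body on stdin and print a short hint.
explain_error() {
  local code
  # Assumption: "error_code" appears only under error.details.
  code=$(sed -n 's/.*"error_code": *"\([^"]*\)".*/\1/p' | head -n 1)

  case "$code" in
    workspace_member_limit_exceeded) echo "member limit reached" ;;
    sandbox_egress_restricted) echo "retry from outside the restricted sandbox" ;;
    *) echo "see the general HTTP errors" ;;
  esac
}

# Assumed sample body; real error responses may carry more fields.
echo '{"error":{"details":{"error_code":"workspace_member_limit_exceeded"}}}' | explain_error
# prints member limit reached
```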

### Example

```bash
curl "https://api.anthropic.com/v1/organizations/workspaces/$WORKSPACE_ID/members" \
    -H 'Content-Type: application/json' \
    -H 'anthropic-version: 2026-10-21' \
    -H "Authorization: Bearer $ANTHROPIC_API_KEY" \
    -d '{
          "user_id": "user_01WxYzAbCdEfGhJkMnPqRsTu",
          "workspace_role": "workspace_admin"
        }'
```

#### Response (200)

```json
{
  "type": "workspace_member",
  "user_id": "user_01WxYzAbCdEfGhJkMnPqRsTu",
  "workspace_id": "wrkspc_01AbCdEfGhJkLmNpQrStUvWx",
  "workspace_role": "workspace_admin"
}
```
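
Each request adds one User, so adding several takes a loop. The sketch below uses a hypothetical `add_members` helper, treats any status other than 200 as a failure, and assumes IDs need no JSON escaping.

```bash
# Hypothetical helper: add several Users with the same role.
# Usage: add_members WORKSPACE_ID ROLE USER_ID...
add_members() {
  local workspace_id="$1" role="$2"
  local user_id http_status
  shift 2

  for user_id in "$@"; do
    # Discard the body and capture only the HTTP status code.
    # Assumption: user_id and role need no JSON escaping.
    http_status=$(curl -sS -o /dev/null -w '%{http_code}' \
      "https://api.anthropic.com/v1/organizations/workspaces/$workspace_id/members" \
      -H 'Content-Type: application/json' \
      -H 'anthropic-version: 2026-10-21' \
      -H "Authorization: Bearer $ANTHROPIC_API_KEY" \
      -d "{\"user_id\": \"$user_id\", \"workspace_role\": \"$role\"}") || return 1

    # Stop at the first failure.
    if [ "$http_status" != 200 ]; then
      echo "failed to add $user_id (HTTP $http_status)" >&2
      return 1
    fi
    echo "added $user_id"
  done
}
```

Stopping at the first failure avoids sending more requests after an error such as `workspace_member_limit_exceeded`, which would likely affect the remaining Users as well.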

## Get Workspace Member

**GET** `/v1/organizations/workspaces/{workspace_id}/members/{user_id}`

Retrieves a single User's membership in a Workspace, including their role.

### Path parameters

- `workspace_id: string`

  ID of the Workspace.

- `user_id: string`

  ID of the User.

### Headers

- `"anthropic-version": optional string`

  The version of the Claude API you want to use.

  See [versioning and version history](https://platform.claude.com/docs/en/api/versioning?sdk=http) for details.

### Returns

- `BetaWorkspaceMember object`

  - `type: "workspace_member"`

    Object type.

    For Workspace Members, this is always `"workspace_member"`.

    default: workspace_member

  - `user_id: string`

    ID of the User.

  - `workspace_id: string`

    ID of the Workspace.

  - `workspace_role: BetaWorkspaceRole`

    Role of the Workspace Member.

    - `"workspace_admin"`

    - `"workspace_billing"`

    - `"workspace_developer"`

    - `"workspace_restricted_developer"`

    - `"workspace_user"`

### Example

```bash
curl "https://api.anthropic.com/v1/organizations/workspaces/$WORKSPACE_ID/members/$USER_ID" \
    -H 'anthropic-version: 2026-10-21' \
    -H "Authorization: Bearer $ANTHROPIC_API_KEY"
```

#### Response (200)

```json
{
  "type": "workspace_member",
  "user_id": "user_01WxYzAbCdEfGhJkMnPqRsTu",
  "workspace_id": "wrkspc_01AbCdEfGhJkLmNpQrStUvWx",
  "workspace_role": "workspace_admin"
}
```
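
When only the role matters, it can be pulled out of this response. Here is a minimal sketch with a hypothetical `member_role` helper, assuming the response has the flat shape shown above.

```bash
# Hypothetical helper: print a member's workspace_role.
# Usage: member_role WORKSPACE_ID USER_ID
member_role() {
  local response
  # --fail makes curl exit non-zero on HTTP 4xx and 5xx responses.
  response=$(curl -sS --fail \
    "https://api.anthropic.com/v1/organizations/workspaces/$1/members/$2" \
    -H 'anthropic-version: 2026-10-21' \
    -H "Authorization: Bearer $ANTHROPIC_API_KEY") || return 1

  # Assumption: workspace_role appears once in the response body.
  printf '%s\n' "$response" | sed -n 's/.*"workspace_role": *"\([^"]*\)".*/\1/p'
}
```

For example, `[ "$(member_role "$WORKSPACE_ID" "$USER_ID")" = workspace_admin ]` succeeds only when the lookup works and the member is an admin.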

## Update Workspace Member

**POST** `/v1/organizations/workspaces/{workspace_id}/members/{user_id}`

Changes the role of an existing Workspace Member.

### Path parameters

- `workspace_id: string`

  ID of the Workspace.

- `user_id: string`

  ID of the User.

### Headers

- `"anthropic-version": optional string`

  The version of the Claude API you want to use.

  See [versioning and version history](https://platform.claude.com/docs/en/api/versioning?sdk=http) for details.

### Body parameters

- `workspace_role: BetaWorkspaceRole`

  New Workspace role for the User.

  - `"workspace_admin"`

  - `"workspace_billing"`

  - `"workspace_developer"`

  - `"workspace_restricted_developer"`

  - `"workspace_user"`

### Returns

- `BetaWorkspaceMember object`

  - `type: "workspace_member"`

    Object type.

    For Workspace Members, this is always `"workspace_member"`.

    default: workspace_member

  - `user_id: string`

    ID of the User.

  - `workspace_id: string`

    ID of the Workspace.

  - `workspace_role: BetaWorkspaceRole`

    Role of the Workspace Member.

    - `"workspace_admin"`

    - `"workspace_billing"`

    - `"workspace_developer"`

    - `"workspace_restricted_developer"`

    - `"workspace_user"`

### Errors

Any method can also return the general [HTTP errors](https://platform.claude.com/docs/en/api/errors?sdk=http).

Each code below is the value of `error.details.error_code` in the response body.

- `workspace_member_limit_exceeded` (HTTP status 400)

  The Workspace has reached the member limit that Anthropic set for it.

- `sandbox_egress_restricted` (HTTP status 403)

  The request came from a Claude sandbox with restricted network access, and such sandboxes cannot call this endpoint. Send the request from outside the sandbox, or from a sandbox with unrestricted network access.

### Example

```bash
curl "https://api.anthropic.com/v1/organizations/workspaces/$WORKSPACE_ID/members/$USER_ID" \
    -H 'Content-Type: application/json' \
    -H 'anthropic-version: 2026-10-21' \
    -H "Authorization: Bearer $ANTHROPIC_API_KEY" \
    -d '{
          "workspace_role": "workspace_admin"
        }'
```

#### Response (200)

```json
{
  "type": "workspace_member",
  "user_id": "user_01WxYzAbCdEfGhJkMnPqRsTu",
  "workspace_id": "wrkspc_01AbCdEfGhJkLmNpQrStUvWx",
  "workspace_role": "workspace_admin"
}
```
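
The response includes the member's `workspace_role`, so a script can confirm the change without a second request. This sketch uses a hypothetical `set_member_role` helper and assumes the returned role reflects the update.

```bash
# Hypothetical helper: update a role and check the role in the response.
# Usage: set_member_role WORKSPACE_ID USER_ID ROLE
set_member_role() {
  local response actual
  # -d makes curl send a POST request.
  response=$(curl -sS --fail \
    "https://api.anthropic.com/v1/organizations/workspaces/$1/members/$2" \
    -H 'Content-Type: application/json' \
    -H 'anthropic-version: 2026-10-21' \
    -H "Authorization: Bearer $ANTHROPIC_API_KEY" \
    -d "{\"workspace_role\": \"$3\"}") || return 1

  # Assumption: the response carries the role in effect after the update.
  actual=$(printf '%s\n' "$response" | sed -n 's/.*"workspace_role": *"\([^"]*\)".*/\1/p')
  if [ "$actual" != "$3" ]; then
    echo "expected $3, got ${actual:-nothing}" >&2
    return 1
  fi
  echo "$2 is now $actual"
}
```

Call it as `set_member_role "$WORKSPACE_ID" "$USER_ID" workspace_developer`. Unlike the create endpoint, this one lists `workspace_billing` among its role values.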

## Delete Workspace Member

**DELETE** `/v1/organizations/workspaces/{workspace_id}/members/{user_id}`

Removes a User from a Workspace.

### Path parameters

- `workspace_id: string`

  ID of the Workspace.

- `user_id: string`

  ID of the User.

### Headers

- `"anthropic-version": optional string`

  The version of the Claude API you want to use.

  See [versioning and version history](https://platform.claude.com/docs/en/api/versioning?sdk=http) for details.

### Returns

- `type: "workspace_member_deleted"`

  Deleted object type.

  For Workspace Members, this is always `"workspace_member_deleted"`.

  default: workspace_member_deleted

- `user_id: string`

  ID of the User.

- `workspace_id: string`

  ID of the Workspace.

### Errors

Any method can also return the general [HTTP errors](https://platform.claude.com/docs/en/api/errors?sdk=http).

Each code below is the value of `error.details.error_code` in the response body.

- `sandbox_egress_restricted` (HTTP status 403)

  The request came from a Claude sandbox with restricted network access, and such sandboxes cannot call this endpoint. Send the request from outside the sandbox, or from a sandbox with unrestricted network access.

### Example

```bash
curl "https://api.anthropic.com/v1/organizations/workspaces/$WORKSPACE_ID/members/$USER_ID" \
    -X DELETE \
    -H 'anthropic-version: 2026-10-21' \
    -H "Authorization: Bearer $ANTHROPIC_API_KEY"
```

#### Response (200)

```json
{
  "type": "workspace_member_deleted",
  "user_id": "user_01WxYzAbCdEfGhJkMnPqRsTu",
  "workspace_id": "wrkspc_01AbCdEfGhJkLmNpQrStUvWx"
}
```
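
Since `type` is always `"workspace_member_deleted"` on success, it can serve as a confirmation check. A minimal sketch follows; `remove_member` is a hypothetical name, and the text match assumes the response shape shown above.

```bash
# Hypothetical helper: remove a member and confirm the response type.
# Usage: remove_member WORKSPACE_ID USER_ID
remove_member() {
  local response
  # --fail makes curl exit non-zero on HTTP 4xx and 5xx responses.
  response=$(curl -sS --fail -X DELETE \
    "https://api.anthropic.com/v1/organizations/workspaces/$1/members/$2" \
    -H 'anthropic-version: 2026-10-21' \
    -H "Authorization: Bearer $ANTHROPIC_API_KEY") || return 1

  # Assumption: a text match on the type field is enough for this flat object.
  if printf '%s\n' "$response" | grep -q '"type": *"workspace_member_deleted"'; then
    echo "removed $2 from $1"
  else
    echo "unexpected response: $response" >&2
    return 1
  fi
}
```

Call it as `remove_member "$WORKSPACE_ID" "$USER_ID"`.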

## Domain types

### Member Remove Response

- `MemberRemoveResponse object`

  Has the same fields as the Delete Workspace Member response.

  - `type: "workspace_member_deleted"`

    Deleted object type.

    For Workspace Members, this is always `"workspace_member_deleted"`.

    default: workspace_member_deleted

  - `user_id: string`

    ID of the User.

  - `workspace_id: string`

    ID of the Workspace.