---
title: Members
url: https://platform.claude.com/docs/en/api/beta/organization/rbac_groups/members
---

# Members

## List RBAC Group Members

**GET** `/v1/organizations/rbac_groups/{rbac_group_id}/members`

List members of an RBAC Group.

The RBAC Groups API is available to Claude Enterprise organizations only.

### Path parameters

- `rbac_group_id: string`

  ID of the RBAC Group.

### Query parameters

- `limit: optional number`

  Number of items to return per page.

  Defaults to `20`. Ranges from `1` to `1000`.

  default: 20, minimum: 1, maximum: 1000

- `page: optional string`

  Set to the `next_page` token from the previous response to retrieve the next page of results.
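
A minimal sketch of how these two query parameters might be sent, assuming `RBAC_GROUP_ID` and `ANTHROPIC_API_KEY` are set in the environment. The function name `fetch_members_page` is hypothetical, and the client-side range check is an optional convenience based on the documented bounds.

```bash
# Hypothetical helper (not part of the API): fetch one page of members.
# Usage: fetch_members_page <limit> [page_token]
# Assumes RBAC_GROUP_ID and ANTHROPIC_API_KEY are set.
fetch_members_page() {
  limit=$1
  page=${2:-}

  # Reject non-numeric values and values outside the documented 1..1000 range.
  case "$limit" in
    ''|*[!0-9]*) echo "limit must be a number" >&2; return 2 ;;
  esac
  if [ "$limit" -lt 1 ] || [ "$limit" -gt 1000 ]; then
    echo "limit must be between 1 and 1000" >&2
    return 2
  fi

  # Collect the query arguments; `page` is sent only when a token is given.
  set -- --data-urlencode "limit=$limit"
  if [ -n "$page" ]; then
    set -- "$@" --data-urlencode "page=$page"
  fi

  # -G moves the URL-encoded data into the query string of a GET request.
  curl -sS -G "https://api.anthropic.com/v1/organizations/rbac_groups/$RBAC_GROUP_ID/members" \
      "$@" \
      -H 'anthropic-version: 2026-10-21' \
      -H "Authorization: Bearer $ANTHROPIC_API_KEY"
}
```

For example, `fetch_members_page 100` requests the first 100 members, and passing a `next_page` token as the second argument requests the page after it.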

### Headers

- `"anthropic-version": optional string`

  The version of the Claude API you want to use.

  Read more about [versioning and our version history](https://platform.claude.com/docs/en/api/versioning?sdk=http).

### Returns

- `data: array of BetaRBACGroupMember`

  - `type: "rbac_group_member"`

    Object type.

    For RBAC Group Members, this is always `"rbac_group_member"`.

    default: rbac_group_member

  - `created_at: string`

    RFC 3339 timestamp of when the User was added to the RBAC Group.

    format: date-time

  - `email: string`

    Email of the User.

  - `rbac_group_id: string`

    ID of the RBAC Group.

  - `user_id: string`

    ID of the User.

- `has_more: boolean`

  Indicates whether there are more results in the requested page direction.

- `next_page: string or null`

  Token to pass as `page` in the subsequent request to retrieve the next page of data.

### Example

```bash
curl "https://api.anthropic.com/v1/organizations/rbac_groups/$RBAC_GROUP_ID/members" \
    -H 'anthropic-version: 2026-10-21' \
    -H "Authorization: Bearer $ANTHROPIC_API_KEY"
```

#### Response (200)

```json
{
  "data": [
    {
      "created_at": "2024-10-30T23:58:27.427722Z",
      "email": "user@example.com",
      "rbac_group_id": "rbac_group_012rppKaSVsmTo6NqRDXQXNF",
      "type": "rbac_group_member",
      "user_id": "user_01WxYzAbCdEfGhJkMnPqRsTu"
    }
  ],
  "has_more": false,
  "next_page": "eyJjdXJzb3IiOiAicmJhY19ncm91cF8wMSJ9"
}
```
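
To collect every member, a client can repeat the request while `has_more` is `true`, passing each `next_page` token back as `page`. The sketch below shows one way to do that; the function name `list_all_member_ids` is hypothetical, and the `grep`/`cut` extraction assumes string values without escaped quotes (a JSON parser would be sturdier).

```bash
# Hypothetical helper (not part of the API): print every member's user_id.
# Assumes RBAC_GROUP_ID and ANTHROPIC_API_KEY are set.
list_all_member_ids() {
  page=""
  while :; do
    # Request the maximum page size; add the token after the first request.
    set -- --data-urlencode "limit=1000"
    if [ -n "$page" ]; then
      set -- "$@" --data-urlencode "page=$page"
    fi

    # --fail makes curl exit non-zero on HTTP 4xx/5xx responses.
    body=$(curl -sS --fail -G \
        "https://api.anthropic.com/v1/organizations/rbac_groups/$RBAC_GROUP_ID/members" \
        "$@" \
        -H 'anthropic-version: 2026-10-21' \
        -H "Authorization: Bearer $ANTHROPIC_API_KEY") || return 1

    # Assumption: values contain no escaped quotes, so field 4 is the value.
    printf '%s\n' "$body" | grep -o '"user_id": *"[^"]*"' | cut -d '"' -f 4

    # Stop when no more results remain or no token is returned.
    printf '%s\n' "$body" | grep -q '"has_more": *true' || break
    page=$(printf '%s\n' "$body" | sed -n 's/.*"next_page": *"\([^"]*\)".*/\1/p')
    [ -n "$page" ] || break
  done
}
```

Checking both fields keeps the loop from repeating the first page if `next_page` is `null`.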

## Add RBAC Group Member

**POST** `/v1/organizations/rbac_groups/{rbac_group_id}/members`

Add a User to an RBAC Group. Membership of groups provisioned by an identity provider (source type `"scim"`) cannot be modified via the API.

The RBAC Groups API is available to Claude Enterprise organizations only.

### Path parameters

- `rbac_group_id: string`

  ID of the RBAC Group.

### Headers

- `"anthropic-version": optional string`

  The version of the Claude API you want to use.

  Read more about [versioning and our version history](https://platform.claude.com/docs/en/api/versioning?sdk=http).

### Body parameters

- `user_id: string`

  ID of the User.

### Returns

- `BetaRBACGroupMember object`

  - `type: "rbac_group_member"`

    Object type.

    For RBAC Group Members, this is always `"rbac_group_member"`.

    default: rbac_group_member

  - `created_at: string`

    RFC 3339 timestamp of when the User was added to the RBAC Group.

    format: date-time

  - `email: string`

    Email of the User.

  - `rbac_group_id: string`

    ID of the RBAC Group.

  - `user_id: string`

    ID of the User.

### Errors

Each code below is the value of `error.details.error_code` in the response body.

Any method can also return the general [HTTP errors](https://platform.claude.com/docs/en/api/errors?sdk=http).

- `rbac_group_grants_owner_access` (HTTP status 400)

  A role attached to an RBAC Group in the request grants owner access, so this API does not add members to that group (directly or through an invite), remove its members, or delete it. Make the change in the organization's admin settings in Claude.

- `rbac_group_owner_access_unconfirmed` (HTTP status 400)

  The API could not finish checking whether an RBAC Group in the request grants owner access, so it made no change. Retrying the same request will not help. Make the change in the organization's admin settings in Claude.

- `sandbox_egress_restricted` (HTTP status 403)

  The request came from a Claude sandbox with restricted network access, and such sandboxes are not allowed to make this request. Send it from outside the sandbox, or from a sandbox with unrestricted network access.
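
A client might branch on these codes to decide what to do next. This is a minimal sketch: the function name `next_step_for_error` and the labels it prints are hypothetical, and the sample body includes only the documented `error.details.error_code` path, so real error bodies may carry more fields.

```bash
# Hypothetical helper (not part of the API): read an error body on stdin
# and print a hypothetical label for the suggested next step.
next_step_for_error() {
  # Assumption: error_code appears once and contains no escaped quotes.
  code=$(sed -n 's/.*"error_code": *"\([^"]*\)".*/\1/p')
  case "$code" in
    rbac_group_grants_owner_access|rbac_group_owner_access_unconfirmed)
      echo "use-admin-settings" ;;
    sandbox_egress_restricted)
      echo "send-from-unrestricted-network" ;;
    *)
      echo "see-general-http-errors" ;;
  esac
}

# Illustrative body containing only the documented path.
echo '{"error":{"details":{"error_code":"sandbox_egress_restricted"}}}' | next_step_for_error
# prints: send-from-unrestricted-network
```

Both HTTP 400 codes map to the same step because each one directs the change to the organization's admin settings.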

### Example

```bash
curl "https://api.anthropic.com/v1/organizations/rbac_groups/$RBAC_GROUP_ID/members" \
    -H 'Content-Type: application/json' \
    -H 'anthropic-version: 2026-10-21' \
    -H "Authorization: Bearer $ANTHROPIC_API_KEY" \
    -d '{
          "user_id": "user_01WxYzAbCdEfGhJkMnPqRsTu"
        }'
```

#### Response (200)

```json
{
  "created_at": "2024-10-30T23:58:27.427722Z",
  "email": "user@example.com",
  "rbac_group_id": "rbac_group_012rppKaSVsmTo6NqRDXQXNF",
  "type": "rbac_group_member",
  "user_id": "user_01WxYzAbCdEfGhJkMnPqRsTu"
}
```
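
The request body takes a single `user_id`, so adding several Users means one request per User. One possible sketch follows; the function name `add_group_members` is hypothetical, and it assumes IDs need no JSON escaping and that only HTTP 200 counts as success.

```bash
# Hypothetical helper (not part of the API): add each given User to the group.
# Usage: add_group_members <user_id>...
# Assumes RBAC_GROUP_ID and ANTHROPIC_API_KEY are set.
add_group_members() {
  failed=0
  for user_id in "$@"; do
    # -w appends the HTTP status code on its own line after the body.
    # Assumption: user IDs need no JSON escaping.
    response=$(curl -sS -w '\n%{http_code}' \
        "https://api.anthropic.com/v1/organizations/rbac_groups/$RBAC_GROUP_ID/members" \
        -H 'Content-Type: application/json' \
        -H 'anthropic-version: 2026-10-21' \
        -H "Authorization: Bearer $ANTHROPIC_API_KEY" \
        -d "{\"user_id\": \"$user_id\"}") || { failed=1; continue; }

    http_status=$(printf '%s\n' "$response" | tail -n 1)
    if [ "$http_status" = "200" ]; then
      echo "added $user_id"
    else
      # Report the status and the error body (all lines but the last).
      echo "failed $user_id (HTTP $http_status)" >&2
      printf '%s\n' "$response" | sed '$d' >&2
      failed=1
    fi
  done
  return "$failed"
}
```

The loop continues past a failure so that one rejected User does not block the rest, and it returns non-zero if any request failed.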

## Remove RBAC Group Member

**DELETE** `/v1/organizations/rbac_groups/{rbac_group_id}/members/{user_id}`

Remove a User from an RBAC Group. Membership of groups provisioned by an identity provider (source type `"scim"`) cannot be modified via the API.

The RBAC Groups API is available to Claude Enterprise organizations only.

### Path parameters

- `rbac_group_id: string`

  ID of the RBAC Group.

- `user_id: string`

  ID of the User.

### Headers

- `"anthropic-version": optional string`

  The version of the Claude API you want to use.

  Read more about [versioning and our version history](https://platform.claude.com/docs/en/api/versioning?sdk=http).

### Returns

- `BetaDeletedRBACGroupMember object`

  - `type: "rbac_group_member_deleted"`

    Deleted object type. For RBAC Group Members, this is always `"rbac_group_member_deleted"`.

    default: rbac_group_member_deleted

  - `rbac_group_id: string`

    ID of the RBAC Group.

  - `user_id: string`

    ID of the User.

### Errors

Each code below is the value of `error.details.error_code` in the response body.

Any method can also return the general [HTTP errors](https://platform.claude.com/docs/en/api/errors?sdk=http).

- `rbac_group_grants_owner_access` (HTTP status 400)

  A role attached to an RBAC Group in the request grants owner access, so this API does not add members to that group (directly or through an invite), remove its members, or delete it. Make the change in the organization's admin settings in Claude.

- `rbac_group_owner_access_unconfirmed` (HTTP status 400)

  The API could not finish checking whether an RBAC Group in the request grants owner access, so it made no change. Retrying the same request will not help. Make the change in the organization's admin settings in Claude.

- `sandbox_egress_restricted` (HTTP status 403)

  The request came from a Claude sandbox with restricted network access, and such sandboxes are not allowed to make this request. Send it from outside the sandbox, or from a sandbox with unrestricted network access.

### Example

```bash
curl "https://api.anthropic.com/v1/organizations/rbac_groups/$RBAC_GROUP_ID/members/$USER_ID" \
    -X DELETE \
    -H 'anthropic-version: 2026-10-21' \
    -H "Authorization: Bearer $ANTHROPIC_API_KEY"
```

#### Response (200)

```json
{
  "rbac_group_id": "rbac_group_012rppKaSVsmTo6NqRDXQXNF",
  "type": "rbac_group_member_deleted",
  "user_id": "user_01WxYzAbCdEfGhJkMnPqRsTu"
}
```
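
A script can confirm the removal by checking for the `rbac_group_member_deleted` type in the response. A minimal sketch, assuming `RBAC_GROUP_ID` and `ANTHROPIC_API_KEY` are set; the function name `remove_group_member` is hypothetical, and any other body is treated as a failure.

```bash
# Hypothetical helper (not part of the API): remove one User from the group.
# Usage: remove_group_member <user_id>
# Assumes RBAC_GROUP_ID and ANTHROPIC_API_KEY are set.
remove_group_member() {
  user_id=$1
  body=$(curl -sS -X DELETE \
      "https://api.anthropic.com/v1/organizations/rbac_groups/$RBAC_GROUP_ID/members/$user_id" \
      -H 'anthropic-version: 2026-10-21' \
      -H "Authorization: Bearer $ANTHROPIC_API_KEY") || return 1

  # Assumption: any body without the deleted-object type is a failure.
  if printf '%s\n' "$body" | grep -q '"type": *"rbac_group_member_deleted"'; then
    echo "removed $user_id"
  else
    printf '%s\n' "$body" >&2
    return 1
  fi
}
```

On failure the body is printed to stderr so that `error.details.error_code` stays visible.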

## Domain types

### Beta Deleted RBAC Group Member

- `BetaDeletedRBACGroupMember object`

  - `type: "rbac_group_member_deleted"`

    Deleted object type. For RBAC Group Members, this is always `"rbac_group_member_deleted"`.

    default: rbac_group_member_deleted

  - `rbac_group_id: string`

    ID of the RBAC Group.

  - `user_id: string`

    ID of the User.

### Beta RBAC Group Member

- `BetaRBACGroupMember object`

  - `type: "rbac_group_member"`

    Object type.

    For RBAC Group Members, this is always `"rbac_group_member"`.

    default: rbac_group_member

  - `created_at: string`

    RFC 3339 timestamp of when the User was added to the RBAC Group.

    format: date-time

  - `email: string`

    Email of the User.

  - `rbac_group_id: string`

    ID of the RBAC Group.

  - `user_id: string`

    ID of the User.
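
Because each object has a fixed `type`, that field can tell the two apart before reading fields that only one of them has, such as `email` and `created_at`. The sketch below illustrates this; `describe_member_object` and `field` are hypothetical names, and the `sed` extraction assumes a single flat object without escaped quotes.

```bash
# Hypothetical helper (not part of the API): summarize one object from stdin.
describe_member_object() {
  json=$(cat)

  # Hypothetical accessor; assumes a flat object with no escaped quotes.
  field() {
    printf '%s\n' "$json" | sed -n "s/.*\"$1\": *\"\([^\"]*\)\".*/\1/p"
  }

  case "$(field type)" in
    rbac_group_member)
      echo "$(field email) joined $(field rbac_group_id) at $(field created_at)" ;;
    rbac_group_member_deleted)
      echo "$(field user_id) removed from $(field rbac_group_id)" ;;
    *)
      echo "unrecognized object type" >&2
      return 1 ;;
  esac
}
```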