---
title: Memories (Amazon Bedrock)
url: https://platform.claude.com/docs/en/api/beta/bedrock/memory_stores/memories
---

# Memories (Amazon Bedrock)

## Create a Memory

**POST** `/anthropic/v1/memory_stores/{memory_store_id}/memories`

Creates a text document at a path inside a memory store.

### Path parameters

- `memory_store_id: string`

  The ID of the memory store to create the memory in (`memstore_...`).

### Query parameters

- `view: optional BetaManagedAgentsMemoryView`

  Whether a `memory` or `memory_version` in the response includes its `content`. Defaults to `full` on retrieve operations and to `basic` on list, create, and update operations.

  With `full`, list operations return at most 20 items per page.

  - `"basic"`

    Return the object with `content` set to `null`. The `content_size_bytes` and `content_sha256` fields remain populated, so sync clients can diff without fetching content.

  - `"full"`

    Return the object with `content` populated. On list endpoints, `view=full` caps `limit` at 20.
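
Because create operations default to `basic`, you need `view=full` to see the stored `content` in the response. The following is a minimal sketch of that request. The function name `create_memory_full` is hypothetical, and the sketch assumes the AWS and `MEMORY_STORE_ID` environment variables are already set.

```bash
# Hypothetical helper: create a memory and ask for its content in the response.
# $1 is the JSON request body.
# Assumes the AWS_* variables and MEMORY_STORE_ID are set.
create_memory_full() {
  curl "https://bedrock.$AWS_REGION.amazonaws.com/anthropic/v1/memory_stores/$MEMORY_STORE_ID/memories?view=full" \
      -H 'Content-Type: application/json' \
      -H 'anthropic-version: 2026-10-21' \
      -H 'anthropic-beta: managed-agents-2026-04-01' \
      --aws-sigv4 "aws:amz:$AWS_REGION:bedrock" \
      --user "$AWS_ACCESS_KEY_ID:$AWS_SECRET_ACCESS_KEY" \
      -H "x-amz-security-token: $AWS_SESSION_TOKEN" \
      -d "$1"
}
```

For example, `create_memory_full '{"content": "", "path": "/projects/foo/notes.md"}'` would create an empty memory.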

### Headers

- `"anthropic-version": optional string`

  The version of the Claude API you want to use.

  See [API versioning](https://platform.claude.com/docs/en/api/versioning?sdk=http) for details and the version history.

- `"anthropic-beta": optional array of AnthropicBeta`

  This endpoint is in beta: although the header is listed as optional, requests must send `managed-agents-2026-04-01` in it.

  - `string`

  - `"computer-use-2024-10-22"`

  - `"computer-use-2025-01-24"`

  - `"output-128k-2025-02-19"`

  - `"mcp-client-2025-04-04"`

  - `"mcp-client-2025-11-20"`

  - `"dev-full-thinking-2025-05-14"`

  - `"interleaved-thinking-2025-05-14"`

  - `"code-execution-2025-05-22"`

  - `"context-1m-2025-08-07"`

  - `"context-management-2025-06-27"`

  - `"model-context-window-exceeded-2025-08-26"`

  - `"fast-mode-2026-02-01"`

  - `"output-300k-2026-03-24"`

  - `"user-profiles-2026-03-24"`

  - `"user-profiles-2026-08-18"`

  - `"user-profiles-2026-09-04"`

  - `"advisor-tool-2026-03-01"`

  - `"managed-agents-2026-04-01"`

  - `"dreaming-2026-04-21"`

  - `"thinking-token-count-2026-05-13"`

  - `"server-side-fallback-2026-06-01"`

  - `"server-side-fallback-2026-07-01"`

  - `"fallback-credit-2026-06-01"`

  - `"fallback-credit-2026-07-01"`

  - `"agent-memory-2026-07-22"`

  - `"mid-conversation-tool-changes-2026-07-01"`

  - `"compact-2026-01-12"`

  - `"computer-use-2025-11-24"`

  - `"mcp-tunnels-2026-06-22"`

  - `"structured-outputs-2025-11-13"`

  - `"task-budgets-2026-03-13"`

  - `"thinking-display-updates-2026-08-18"`

  - `"mid-conversation-output-config-2026-07-01"`

  - `"thinking-binding-controls-2026-08-01"`

  - `"mid-conversation-system-clear-at-2026-08-21"`

  - `"compact-2026-09-04"`

  - `"inline-tools-2026-09-15"`

  - `"mcp-client-2026-09-15"`

  - `"ce-plugins-2026-09-01"`

  - `"spend-limit-reads-2026-09-26"`

  - `"telemetry-destinations-2026-08-11"`

  - `"webhooks-2026-10-07"`

  - `"admin-user-sign-out-2026-10-08"`

  - `"message-threads-2026-08-12"`

  - `"analytics-usage-cost-2026-08-24"`

  - `"experimental-claude-tag-2026-10-21"`

  - `"admin-ip-allowlist-2026-10-22"`

  - `"ce-claude-code-managed-settings-2026-10-06"`

  - `"ce-connectors-2026-09-16"`

  - `"ce-project-tags-2026-10-09"`

  - `"efs-2026-10-01"`

  - `"google-managed-data-controls-2026-09-01"`

  - `"mcp-client-2026-11-21"`

  - `"platform-efs-attestation-2026-11-05"`

  - `"resumption-2026-10-08"`

  - `"thinking-display-titles-2026-12-01"`

  - `"user-profiles-billing-2026-10-01"`

### Body parameters

- `content: string or null`

  The UTF-8 text content of the new memory. Pass `""` to create an empty memory.

  The maximum size is 100 kB (102,400 bytes).

- `path: string`

  The path of the new memory, such as `/projects/foo/notes.md`. Paths are case-sensitive.

  A path starts with `/` and has 1 to 20 segments. A segment can't be empty and can't be `.` or `..`. A path can't contain control characters, format characters, or the line and paragraph separators U+2028 and U+2029. It must be in Unicode Normalization Form C and at most 1,024 bytes long.

  minLength: 2, maxLength: 1024, pattern: ^(/[^/ ]+)+$
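
Most of these rules can be checked locally before you send a request. The sketch below is a partial pre-flight check, and both function names are hypothetical. It applies the listed pattern as written (which also rejects spaces), and it skips the rules on format characters, U+2028, U+2029, and Unicode normalization, so the server remains the final authority.

```bash
# Hypothetical helper: succeed if $1 passes a subset of the path rules.
# Format characters, U+2028/U+2029, and normalization are NOT checked.
is_valid_memory_path() {
  local path="$1" bytes segments

  # Reject control characters such as tabs and newlines.
  case "$path" in *[[:cntrl:]]*) return 1 ;; esac

  # Apply the listed pattern: one or more non-empty segments, each after a slash.
  printf '%s\n' "$path" | LC_ALL=C grep -Eqx '(/[^/ ]+)+' || return 1

  # Reject "." and ".." segments. The appended slash also catches a final segment.
  case "$path/" in */./* | */../*) return 1 ;; esac

  # Each segment starts with one slash, so the slash count is the segment count.
  bytes=$(( $(printf '%s' "$path" | wc -c) ))
  segments=$(( $(printf '%s' "$path" | tr -cd '/' | wc -c) ))
  [ "$bytes" -le 1024 ] && [ "$segments" -le 20 ]
}

# Hypothetical helper: succeed if file $1 is within the 102,400-byte content limit.
fits_memory_size() {
  [ $(( $(wc -c < "$1") )) -le 102400 ]
}
```

Both limits are in bytes, so the sketch uses `wc -c` rather than a character count.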

### Returns

- `BetaManagedAgentsMemory object`

  A text document at a path inside a memory store.

  `content` is `null` when the response uses `view=basic`. `content_size_bytes` and `content_sha256` are always set, so you can detect changes without fetching the content. To retrieve, update, or delete a memory, pass its ID, which stays the same when its path changes.

  See the [memory guide](https://platform.claude.com/docs/en/managed-agents/memory?sdk=http#view-and-edit-memories) to learn more about working with memories.

  - `type: "memory"`

  - `id: string`

    The unique ID of the memory (`mem_...`). It stays the same when the memory's path changes.

    To retrieve, update, or delete the memory, pass this ID.

  - `content_sha256: string`

    Lowercase hex SHA-256 digest of the UTF-8 `content` bytes (64 characters). The server applies no normalization, so clients can compute the same hash locally for staleness checks and as the value for a `content_sha256` precondition on update. Always populated, regardless of `view`.

  - `content_size_bytes: number`

    The size of the memory's `content` in UTF-8 bytes. It is set regardless of `view`.

    format: int32

  - `created_at: string`

    When this memory was created, in RFC 3339 format.

    format: date-time

  - `memory_store_id: string`

    ID of the memory store this memory belongs to (a `memstore_...` value).

  - `memory_version_id: string`

    The ID of the memory version that holds the memory's current content (`memver_...`).

    Memory versions don't have a flag that marks the latest one. To find the current version, compare each version's ID with this field.

    See the [memory guide](https://platform.claude.com/docs/en/managed-agents/memory?sdk=http#audit-memory-changes) to learn more about memory versions.

  - `path: string`

    Hierarchical path of the memory within the store, e.g. `/projects/foo/notes.md`. Always starts with `/`. Paths are case-sensitive and unique within a store. Maximum 1,024 bytes.

  - `updated_at: string`

    When the memory was last changed, in RFC 3339 format.

    To find out who made the change, look at `created_by` on the memory version that `memory_version_id` references.

    format: date-time

  - `content: optional string or null`

    The memory's UTF-8 text content, or `null` when the response uses `view=basic`.

    The maximum size is 100 kB (102,400 bytes).
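
Since the server doesn't normalize `content` before hashing it, a client can reproduce `content_sha256` from a local copy. A minimal sketch of that staleness check follows. It assumes the file holds UTF-8 text and that GNU `sha256sum` is available, and both function names are hypothetical.

```bash
# Hypothetical helper: print the lowercase hex SHA-256 digest of file $1.
# Assumes GNU coreutils sha256sum.
local_sha256() {
  sha256sum < "$1" | cut -d ' ' -f 1
}

# Hypothetical helper: succeed if file $1 no longer matches the
# content_sha256 value passed as $2.
is_stale() {
  [ "$(local_sha256 "$1")" != "$2" ]
}
```

The digest covers every byte, so a trailing newline added by an editor is enough to change it.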

### Example

```bash
# Create a memory. The request is signed with AWS Signature Version 4.
curl "https://bedrock.$AWS_REGION.amazonaws.com/anthropic/v1/memory_stores/$MEMORY_STORE_ID/memories" \
    -H 'Content-Type: application/json' \
    -H 'anthropic-version: 2026-10-21' \
    -H 'anthropic-beta: managed-agents-2026-04-01' \
    --aws-sigv4 "aws:amz:$AWS_REGION:bedrock" \
    --user "$AWS_ACCESS_KEY_ID:$AWS_SECRET_ACCESS_KEY" \
    -H "x-amz-security-token: $AWS_SESSION_TOKEN" \
    -d '{
          "content": "content",
          "path": "/P"
        }'
```

#### Response (200)

```json
{
  "id": "id",
  "content_sha256": "content_sha256",
  "content_size_bytes": 0,
  "created_at": "2019-12-27T18:11:19.117Z",
  "memory_store_id": "memory_store_id",
  "memory_version_id": "memory_version_id",
  "path": "path",
  "type": "memory",
  "updated_at": "2019-12-27T18:11:19.117Z",
  "content": "content"
}
```

## List Memories

**GET** `/anthropic/v1/memory_stores/{memory_store_id}/memories`

Lists the memories in a memory store, one page at a time.

### Path parameters

- `memory_store_id: string`

  The ID of the memory store to list memories from (`memstore_...`).

### Query parameters

- `depth: optional number`

  How far below `path_prefix` to list. Defaults to `0`, which lists every memory below the prefix.

  Pass `1` to list only the direct children. Deeper memories are then grouped into `memory_prefix` items.

  format: int32, maximum: 1

- `limit: optional number`

  The maximum number of items to return per page, from 1 to 100. Defaults to 20.

  With `view=full`, a page holds at most 20 items. `memory` and `memory_prefix` items both count toward the limit.

  format: int32

- `page: optional string`

  The `next_page` value from a previous response, to get the next page. Omit it to get the first page.

- `path_prefix: optional string`

  Return only memories whose path starts with this prefix, such as `/notes/`. Omit it to list the whole store.

  The prefix must end with `/` and matches whole segments, so `/notes/` matches `/notes/todo.md` but not `/notes-archive/todo.md`. Because this value appears in request URLs, don't include secrets or personally identifiable information.

- `view: optional BetaManagedAgentsMemoryView`

  Whether each memory in the response includes `content`. Defaults to `basic`, which sets it to `null`.

  With `full`, a page holds at most 20 items.

  - `"basic"`

    Return the object with `content` set to `null`. The `content_size_bytes` and `content_sha256` fields remain populated, so sync clients can diff without fetching content.

  - `"full"`

    Return the object with `content` populated. On list endpoints, `view=full` caps `limit` at 20.
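
Combining `depth=1` with `path_prefix` gives a directory-style listing. The sketch below shows one way to send that request. The function name `list_directory` is hypothetical, and the AWS and `MEMORY_STORE_ID` environment variables are assumed to be set.

```bash
# Hypothetical helper: list the direct children of prefix $1.
# Assumes the AWS_* variables and MEMORY_STORE_ID are set.
list_directory() {
  # path_prefix must end with a slash.
  case "$1" in
    */) ;;
    *) echo "prefix must end with /" >&2; return 1 ;;
  esac

  # -G moves the URL-encoded values into the query string of a GET request.
  curl -G "https://bedrock.$AWS_REGION.amazonaws.com/anthropic/v1/memory_stores/$MEMORY_STORE_ID/memories" \
      --data-urlencode 'depth=1' \
      --data-urlencode "path_prefix=$1" \
      -H 'anthropic-version: 2026-10-21' \
      -H 'anthropic-beta: managed-agents-2026-04-01' \
      --aws-sigv4 "aws:amz:$AWS_REGION:bedrock" \
      --user "$AWS_ACCESS_KEY_ID:$AWS_SECRET_ACCESS_KEY" \
      -H "x-amz-security-token: $AWS_SESSION_TOKEN"
}
```

To drill down, call it again with the `path` of a returned `memory_prefix` item, such as `list_directory /projects/foo/`.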

### Headers

- `"anthropic-version": optional string`

  The version of the Claude API you want to use.

  See [API versioning](https://platform.claude.com/docs/en/api/versioning?sdk=http) for details and the version history.

- `"anthropic-beta": optional array of AnthropicBeta`

  This endpoint is in beta: although the header is listed as optional, requests must send `managed-agents-2026-04-01` in it.

  - `string`

  - `"computer-use-2024-10-22"`

  - `"computer-use-2025-01-24"`

  - `"output-128k-2025-02-19"`

  - `"mcp-client-2025-04-04"`

  - `"mcp-client-2025-11-20"`

  - `"dev-full-thinking-2025-05-14"`

  - `"interleaved-thinking-2025-05-14"`

  - `"code-execution-2025-05-22"`

  - `"context-1m-2025-08-07"`

  - `"context-management-2025-06-27"`

  - `"model-context-window-exceeded-2025-08-26"`

  - `"fast-mode-2026-02-01"`

  - `"output-300k-2026-03-24"`

  - `"user-profiles-2026-03-24"`

  - `"user-profiles-2026-08-18"`

  - `"user-profiles-2026-09-04"`

  - `"advisor-tool-2026-03-01"`

  - `"managed-agents-2026-04-01"`

  - `"dreaming-2026-04-21"`

  - `"thinking-token-count-2026-05-13"`

  - `"server-side-fallback-2026-06-01"`

  - `"server-side-fallback-2026-07-01"`

  - `"fallback-credit-2026-06-01"`

  - `"fallback-credit-2026-07-01"`

  - `"agent-memory-2026-07-22"`

  - `"mid-conversation-tool-changes-2026-07-01"`

  - `"compact-2026-01-12"`

  - `"computer-use-2025-11-24"`

  - `"mcp-tunnels-2026-06-22"`

  - `"structured-outputs-2025-11-13"`

  - `"task-budgets-2026-03-13"`

  - `"thinking-display-updates-2026-08-18"`

  - `"mid-conversation-output-config-2026-07-01"`

  - `"thinking-binding-controls-2026-08-01"`

  - `"mid-conversation-system-clear-at-2026-08-21"`

  - `"compact-2026-09-04"`

  - `"inline-tools-2026-09-15"`

  - `"mcp-client-2026-09-15"`

  - `"ce-plugins-2026-09-01"`

  - `"spend-limit-reads-2026-09-26"`

  - `"telemetry-destinations-2026-08-11"`

  - `"webhooks-2026-10-07"`

  - `"admin-user-sign-out-2026-10-08"`

  - `"message-threads-2026-08-12"`

  - `"analytics-usage-cost-2026-08-24"`

  - `"experimental-claude-tag-2026-10-21"`

  - `"admin-ip-allowlist-2026-10-22"`

  - `"ce-claude-code-managed-settings-2026-10-06"`

  - `"ce-connectors-2026-09-16"`

  - `"ce-project-tags-2026-10-09"`

  - `"efs-2026-10-01"`

  - `"google-managed-data-controls-2026-09-01"`

  - `"mcp-client-2026-11-21"`

  - `"platform-efs-attestation-2026-11-05"`

  - `"resumption-2026-10-08"`

  - `"thinking-display-titles-2026-12-01"`

  - `"user-profiles-billing-2026-10-01"`

### Returns

- `data: optional array of BetaManagedAgentsMemoryListItem`

  One page of results. Each item is either a `memory` object or, when `depth` is `1`, a `memory_prefix` rollup marker. Items are returned in a stable, server-defined order.

  - `BetaManagedAgentsMemory object`

    A text document at a path inside a memory store.

    `content` is `null` when the response uses `view=basic`. `content_size_bytes` and `content_sha256` are always set, so you can detect changes without fetching the content. To retrieve, update, or delete a memory, pass its ID, which stays the same when its path changes.

    See the [memory guide](https://platform.claude.com/docs/en/managed-agents/memory?sdk=http#view-and-edit-memories) to learn more about working with memories.

    - `type: "memory"`

    - `id: string`

      The unique ID of the memory (`mem_...`). It stays the same when the memory's path changes.

      To retrieve, update, or delete the memory, pass this ID.

    - `content_sha256: string`

      Lowercase hex SHA-256 digest of the UTF-8 `content` bytes (64 characters). The server applies no normalization, so clients can compute the same hash locally for staleness checks and as the value for a `content_sha256` precondition on update. Always populated, regardless of `view`.

    - `content_size_bytes: number`

      The size of the memory's `content` in UTF-8 bytes. It is set regardless of `view`.

      format: int32

    - `created_at: string`

      When this memory was created, in RFC 3339 format.

      format: date-time

    - `memory_store_id: string`

      ID of the memory store this memory belongs to (a `memstore_...` value).

    - `memory_version_id: string`

      The ID of the memory version that holds the memory's current content (`memver_...`).

      Memory versions don't have a flag that marks the latest one. To find the current version, compare each version's ID with this field.

      See the [memory guide](https://platform.claude.com/docs/en/managed-agents/memory?sdk=http#audit-memory-changes) to learn more about memory versions.

    - `path: string`

      Hierarchical path of the memory within the store, e.g. `/projects/foo/notes.md`. Always starts with `/`. Paths are case-sensitive and unique within a store. Maximum 1,024 bytes.

    - `updated_at: string`

      When the memory was last changed, in RFC 3339 format.

      To find out who made the change, look at `created_by` on the memory version that `memory_version_id` references.

      format: date-time

    - `content: optional string or null`

      The memory's UTF-8 text content, or `null` when the response uses `view=basic`.

      The maximum size is 100 kB (102,400 bytes).

  - `BetaManagedAgentsMemoryPrefix object`

    A directory marker that [List Memories](https://platform.claude.com/docs/en/api/beta/memory_stores/memories/list?sdk=http) returns instead of the memories below the requested `depth`.

    It stands for one or more memories whose paths start with `path`. It isn't a stored object and doesn't have an ID. Each marker counts toward the page `limit`.

    - `type: "memory_prefix"`

    - `path: string`

      The rolled-up path prefix, including a trailing `/` (e.g. `/projects/foo/`). Pass this value as `path_prefix` on a subsequent list call to drill into the directory.

- `next_page: optional string or null`

  The value to pass as `page` to get the next page, or `null` if there are no more results.
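
To read a whole store, pass each `next_page` value back as `page` until it is `null`. The loop below is a minimal sketch of that pattern. The function name `list_all_memories` is hypothetical, the AWS and `MEMORY_STORE_ID` environment variables are assumed to be set, and `sed` stands in for a real JSON parser.

```bash
# Hypothetical helper: print every page of results in order.
# Assumes the AWS_* variables and MEMORY_STORE_ID are set.
list_all_memories() {
  local page='' body
  while :; do
    # The page parameter is sent only when $page is non-empty.
    body=$(curl -sS --fail -G "https://bedrock.$AWS_REGION.amazonaws.com/anthropic/v1/memory_stores/$MEMORY_STORE_ID/memories" \
        --data-urlencode 'limit=100' \
        ${page:+--data-urlencode "page=$page"} \
        -H 'anthropic-version: 2026-10-21' \
        -H 'anthropic-beta: managed-agents-2026-04-01' \
        --aws-sigv4 "aws:amz:$AWS_REGION:bedrock" \
        --user "$AWS_ACCESS_KEY_ID:$AWS_SECRET_ACCESS_KEY" \
        -H "x-amz-security-token: $AWS_SESSION_TOKEN") || return 1
    printf '%s\n' "$body"

    # A null or missing next_page yields an empty string and ends the loop.
    page=$(printf '%s\n' "$body" | sed -n 's/.*"next_page": *"\([^"]*\)".*/\1/p')
    [ -n "$page" ] || break
  done
}
```

The sketch keeps the default `basic` view, which allows 100 items per page instead of 20.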

### Example

```bash
# List the first page of memories with the default basic view.
curl "https://bedrock.$AWS_REGION.amazonaws.com/anthropic/v1/memory_stores/$MEMORY_STORE_ID/memories" \
    -H 'anthropic-version: 2026-10-21' \
    -H 'anthropic-beta: managed-agents-2026-04-01' \
    --aws-sigv4 "aws:amz:$AWS_REGION:bedrock" \
    --user "$AWS_ACCESS_KEY_ID:$AWS_SECRET_ACCESS_KEY" \
    -H "x-amz-security-token: $AWS_SESSION_TOKEN"
```

#### Response (200)

```json
{
  "data": [
    {
      "id": "mem_011CZkZ9X2dpNyB6YbtxvB6e",
      "content_sha256": "ba7936d94c84d948a2232088f78228f175df6a8353b2d5bc9228eee5794a0024",
      "content_size_bytes": 28,
      "created_at": "2026-03-15T10:00:00Z",
      "memory_store_id": "memstore_01Wf3kQ8tZxB2mVr7HcJ4aNd",
      "memory_version_id": "memver_011CZkZBJq5dWxk9fVLNcPht",
      "path": "/preferences/formatting.md",
      "type": "memory",
      "updated_at": "2026-03-15T10:00:00Z",
      "content": null
    }
  ],
  "next_page": "page_MjAyNS0wNS0xNFQwMDowMDowMFo="
}
```

## Retrieve a Memory

**GET** `/anthropic/v1/memory_stores/{memory_store_id}/memories/{memory_id}`

Retrieves a single memory by its ID.

### Path parameters

- `memory_store_id: string`

  The ID of the memory store that holds the memory (`memstore_...`).

- `memory_id: string`

  The ID of the memory to retrieve (`mem_...`).

### Query parameters

- `view: optional BetaManagedAgentsMemoryView`

  Whether a `memory` or `memory_version` in the response includes its `content`. Defaults to `full` on retrieve operations and to `basic` on list, create, and update operations.

  With `full`, list operations return at most 20 items per page.

  - `"basic"`

    Return the object with `content` set to `null`. The `content_size_bytes` and `content_sha256` fields remain populated, so sync clients can diff without fetching content.

  - `"full"`

    Return the object with `content` populated. On list endpoints, `view=full` caps `limit` at 20.
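
Retrieve operations default to `full`, so a sync client that only needs the digest can request `basic` explicitly. A minimal sketch follows. The function name `remote_sha256` is hypothetical, the AWS and `MEMORY_STORE_ID` environment variables are assumed to be set, and `sed` stands in for a real JSON parser.

```bash
# Hypothetical helper: print the content_sha256 of memory $1 without its content.
# Assumes the AWS_* variables and MEMORY_STORE_ID are set.
remote_sha256() {
  curl -sS --fail "https://bedrock.$AWS_REGION.amazonaws.com/anthropic/v1/memory_stores/$MEMORY_STORE_ID/memories/$1?view=basic" \
      -H 'anthropic-version: 2026-10-21' \
      -H 'anthropic-beta: managed-agents-2026-04-01' \
      --aws-sigv4 "aws:amz:$AWS_REGION:bedrock" \
      --user "$AWS_ACCESS_KEY_ID:$AWS_SECRET_ACCESS_KEY" \
      -H "x-amz-security-token: $AWS_SESSION_TOKEN" |
    sed -n 's/.*"content_sha256": *"\([a-f0-9]\{64\}\)".*/\1/p'
}
```

If the printed digest differs from the one you stored, retrieve the memory again with `view=full`. Empty output means the request failed or the field wasn't found.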

### Headers

- `"anthropic-version": optional string`

  The version of the Claude API you want to use.

  See [API versioning](https://platform.claude.com/docs/en/api/versioning?sdk=http) for details and the version history.

- `"anthropic-beta": optional array of AnthropicBeta`

  This endpoint is in beta: although the header is listed as optional, requests must send `managed-agents-2026-04-01` in it.

  - `string`

  - `"computer-use-2024-10-22"`

  - `"computer-use-2025-01-24"`

  - `"output-128k-2025-02-19"`

  - `"mcp-client-2025-04-04"`

  - `"mcp-client-2025-11-20"`

  - `"dev-full-thinking-2025-05-14"`

  - `"interleaved-thinking-2025-05-14"`

  - `"code-execution-2025-05-22"`

  - `"context-1m-2025-08-07"`

  - `"context-management-2025-06-27"`

  - `"model-context-window-exceeded-2025-08-26"`

  - `"fast-mode-2026-02-01"`

  - `"output-300k-2026-03-24"`

  - `"user-profiles-2026-03-24"`

  - `"user-profiles-2026-08-18"`

  - `"user-profiles-2026-09-04"`

  - `"advisor-tool-2026-03-01"`

  - `"managed-agents-2026-04-01"`

  - `"dreaming-2026-04-21"`

  - `"thinking-token-count-2026-05-13"`

  - `"server-side-fallback-2026-06-01"`

  - `"server-side-fallback-2026-07-01"`

  - `"fallback-credit-2026-06-01"`

  - `"fallback-credit-2026-07-01"`

  - `"agent-memory-2026-07-22"`

  - `"mid-conversation-tool-changes-2026-07-01"`

  - `"compact-2026-01-12"`

  - `"computer-use-2025-11-24"`

  - `"mcp-tunnels-2026-06-22"`

  - `"structured-outputs-2025-11-13"`

  - `"task-budgets-2026-03-13"`

  - `"thinking-display-updates-2026-08-18"`

  - `"mid-conversation-output-config-2026-07-01"`

  - `"thinking-binding-controls-2026-08-01"`

  - `"mid-conversation-system-clear-at-2026-08-21"`

  - `"compact-2026-09-04"`

  - `"inline-tools-2026-09-15"`

  - `"mcp-client-2026-09-15"`

  - `"ce-plugins-2026-09-01"`

  - `"spend-limit-reads-2026-09-26"`

  - `"telemetry-destinations-2026-08-11"`

  - `"webhooks-2026-10-07"`

  - `"admin-user-sign-out-2026-10-08"`

  - `"message-threads-2026-08-12"`

  - `"analytics-usage-cost-2026-08-24"`

  - `"experimental-claude-tag-2026-10-21"`

  - `"admin-ip-allowlist-2026-10-22"`

  - `"ce-claude-code-managed-settings-2026-10-06"`

  - `"ce-connectors-2026-09-16"`

  - `"ce-project-tags-2026-10-09"`

  - `"efs-2026-10-01"`

  - `"google-managed-data-controls-2026-09-01"`

  - `"mcp-client-2026-11-21"`

  - `"platform-efs-attestation-2026-11-05"`

  - `"resumption-2026-10-08"`

  - `"thinking-display-titles-2026-12-01"`

  - `"user-profiles-billing-2026-10-01"`

### Returns

- `BetaManagedAgentsMemory object`

  A text document at a path inside a memory store.

  `content` is `null` when the response uses `view=basic`. `content_size_bytes` and `content_sha256` are always set, so you can detect changes without fetching the content. To retrieve, update, or delete a memory, pass its ID, which stays the same when its path changes.

  See the [memory guide](https://platform.claude.com/docs/en/managed-agents/memory?sdk=http#view-and-edit-memories) to learn more about working with memories.

  - `type: "memory"`

  - `id: string`

    The unique ID of the memory (`mem_...`). It stays the same when the memory's path changes.

    To retrieve, update, or delete the memory, pass this ID.

  - `content_sha256: string`

    Lowercase hex SHA-256 digest of the UTF-8 `content` bytes (64 characters). The server applies no normalization, so clients can compute the same hash locally for staleness checks and as the value for a `content_sha256` precondition on update. Always populated, regardless of `view`.

  - `content_size_bytes: number`

    The size of the memory's `content` in UTF-8 bytes. It is set regardless of `view`.

    format: int32

  - `created_at: string`

    When this memory was created, in RFC 3339 format.

    format: date-time

  - `memory_store_id: string`

    ID of the memory store this memory belongs to (a `memstore_...` value).

  - `memory_version_id: string`

    The ID of the memory version that holds the memory's current content (`memver_...`).

    Memory versions don't have a flag that marks the latest one. To find the current version, compare each version's ID with this field.

    See the [memory guide](https://platform.claude.com/docs/en/managed-agents/memory?sdk=http#audit-memory-changes) to learn more about memory versions.

  - `path: string`

    Hierarchical path of the memory within the store, e.g. `/projects/foo/notes.md`. Always starts with `/`. Paths are case-sensitive and unique within a store. Maximum 1,024 bytes.

  - `updated_at: string`

    When the memory was last changed, in RFC 3339 format.

    To find out who made the change, look at `created_by` on the memory version that `memory_version_id` references.

    format: date-time

  - `content: optional string or null`

    The memory's UTF-8 text content, or `null` when the response uses `view=basic`.

    The maximum size is 100 kB (102,400 bytes).
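
With no flag on the latest version, the check comes down to comparing a version ID with `memory_version_id`. The sketch below shows one way to do it. The function name `is_current_version` is hypothetical, the AWS and `MEMORY_STORE_ID` environment variables are assumed to be set, and `sed` stands in for a real JSON parser.

```bash
# Hypothetical helper: succeed if version $2 holds the current content of memory $1.
# Assumes the AWS_* variables and MEMORY_STORE_ID are set.
is_current_version() {
  local current
  current=$(curl -sS --fail "https://bedrock.$AWS_REGION.amazonaws.com/anthropic/v1/memory_stores/$MEMORY_STORE_ID/memories/$1?view=basic" \
      -H 'anthropic-version: 2026-10-21' \
      -H 'anthropic-beta: managed-agents-2026-04-01' \
      --aws-sigv4 "aws:amz:$AWS_REGION:bedrock" \
      --user "$AWS_ACCESS_KEY_ID:$AWS_SECRET_ACCESS_KEY" \
      -H "x-amz-security-token: $AWS_SESSION_TOKEN" |
    sed -n 's/.*"memory_version_id": *"\([^"]*\)".*/\1/p')

  # An empty value (for example, after a failed request) never counts as a match.
  [ -n "$current" ] && [ "$current" = "$2" ]
}
```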

### Example

```bash
# Retrieve a memory with the default full view, which includes its content.
curl "https://bedrock.$AWS_REGION.amazonaws.com/anthropic/v1/memory_stores/$MEMORY_STORE_ID/memories/$MEMORY_ID" \
    -H 'anthropic-version: 2026-10-21' \
    -H 'anthropic-beta: managed-agents-2026-04-01' \
    --aws-sigv4 "aws:amz:$AWS_REGION:bedrock" \
    --user "$AWS_ACCESS_KEY_ID:$AWS_SECRET_ACCESS_KEY" \
    -H "x-amz-security-token: $AWS_SESSION_TOKEN"
```

#### Response (200)

```json
{
  "id": "id",
  "content_sha256": "content_sha256",
  "content_size_bytes": 0,
  "created_at": "2019-12-27T18:11:19.117Z",
  "memory_store_id": "memory_store_id",
  "memory_version_id": "memory_version_id",
  "path": "path",
  "type": "memory",
  "updated_at": "2019-12-27T18:11:19.117Z",
  "content": "content"
}
```

## Update a Memory

**POST** `/anthropic/v1/memory_stores/{memory_store_id}/memories/{memory_id}`

Updates a memory's content, path, or both.

### Path parameters

- `memory_store_id: string`

  The ID of the memory store that holds the memory (`memstore_...`).

- `memory_id: string`

  The ID of the memory to update (`mem_...`).

### Query parameters

- `view: optional BetaManagedAgentsMemoryView`

  Whether a `memory` or `memory_version` in the response includes its `content`. Defaults to `full` on retrieve operations and to `basic` on list, create, and update operations.

  With `full`, list operations return at most 20 items per page.

  - `"basic"`

    Return the object with `content` set to `null`. The `content_size_bytes` and `content_sha256` fields remain populated, so sync clients can diff without fetching content.

  - `"full"`

    Return the object with `content` populated. On list endpoints, `view=full` caps `limit` at 20.

### Headers

- `"anthropic-version": optional string`

  The version of the Claude API you want to use.

  See [API versioning](https://platform.claude.com/docs/en/api/versioning?sdk=http) for details and the version history.

- `"anthropic-beta": optional array of AnthropicBeta`

  This endpoint is in beta: although the header is listed as optional, requests must send `managed-agents-2026-04-01` in it.

  - `string`

  - `"computer-use-2024-10-22"`

  - `"computer-use-2025-01-24"`

  - `"output-128k-2025-02-19"`

  - `"mcp-client-2025-04-04"`

  - `"mcp-client-2025-11-20"`

  - `"dev-full-thinking-2025-05-14"`

  - `"interleaved-thinking-2025-05-14"`

  - `"code-execution-2025-05-22"`

  - `"context-1m-2025-08-07"`

  - `"context-management-2025-06-27"`

  - `"model-context-window-exceeded-2025-08-26"`

  - `"fast-mode-2026-02-01"`

  - `"output-300k-2026-03-24"`

  - `"user-profiles-2026-03-24"`

  - `"user-profiles-2026-08-18"`

  - `"user-profiles-2026-09-04"`

  - `"advisor-tool-2026-03-01"`

  - `"managed-agents-2026-04-01"`

  - `"dreaming-2026-04-21"`

  - `"thinking-token-count-2026-05-13"`

  - `"server-side-fallback-2026-06-01"`

  - `"server-side-fallback-2026-07-01"`

  - `"fallback-credit-2026-06-01"`

  - `"fallback-credit-2026-07-01"`

  - `"agent-memory-2026-07-22"`

  - `"mid-conversation-tool-changes-2026-07-01"`

  - `"compact-2026-01-12"`

  - `"computer-use-2025-11-24"`

  - `"mcp-tunnels-2026-06-22"`

  - `"structured-outputs-2025-11-13"`

  - `"task-budgets-2026-03-13"`

  - `"thinking-display-updates-2026-08-18"`

  - `"mid-conversation-output-config-2026-07-01"`

  - `"thinking-binding-controls-2026-08-01"`

  - `"mid-conversation-system-clear-at-2026-08-21"`

  - `"compact-2026-09-04"`

  - `"inline-tools-2026-09-15"`

  - `"mcp-client-2026-09-15"`

  - `"ce-plugins-2026-09-01"`

  - `"spend-limit-reads-2026-09-26"`

  - `"telemetry-destinations-2026-08-11"`

  - `"webhooks-2026-10-07"`

  - `"admin-user-sign-out-2026-10-08"`

  - `"message-threads-2026-08-12"`

  - `"analytics-usage-cost-2026-08-24"`

  - `"experimental-claude-tag-2026-10-21"`

  - `"admin-ip-allowlist-2026-10-22"`

  - `"ce-claude-code-managed-settings-2026-10-06"`

  - `"ce-connectors-2026-09-16"`

  - `"ce-project-tags-2026-10-09"`

  - `"efs-2026-10-01"`

  - `"google-managed-data-controls-2026-09-01"`

  - `"mcp-client-2026-11-21"`

  - `"platform-efs-attestation-2026-11-05"`

  - `"resumption-2026-10-08"`

  - `"thinking-display-titles-2026-12-01"`

  - `"user-profiles-billing-2026-10-01"`

### Body parameters

- `content: optional string or null`

  New UTF-8 text content for the memory. Maximum 100 kB (102,400 bytes). Omit to leave the content unchanged (e.g., for a rename-only update).

- `path: optional string or null`

  The new path of the memory, which renames it. Omit it to keep the current path.

  The memory keeps its `id`. A path starts with `/` and has 1 to 20 segments. A segment can't be empty and can't be `.` or `..`. A path can't contain control characters, format characters, or the line and paragraph separators U+2028 and U+2029. It must be in Unicode Normalization Form C and at most 1,024 bytes long. Paths are case-sensitive.

  minLength: 2, maxLength: 1024, pattern: ^(/[^/ ]+)+$

- `precondition: optional BetaManagedAgentsPrecondition`

  The condition that the memory must meet for the update to apply. Omit it to update unconditionally.

  If the condition fails, the request fails with HTTP status 409.

  - `type: "content_sha256"`

  - `content_sha256: optional string`

    Expected `content_sha256` of the stored memory (64 lowercase hexadecimal characters). Typically the `content_sha256` returned by a prior read or list call. Because the server applies no content normalization, clients can also compute this locally as the SHA-256 of the UTF-8 content bytes.

    pattern: ^[a-f0-9]{64}$
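
A precondition lets you avoid overwriting a change that someone else made after your last read. The following is a minimal sketch of such a conditional update. The function name `update_if_unchanged` and its exit codes are hypothetical, the new content is assumed to be passed as an already-encoded JSON string, and the AWS and `MEMORY_STORE_ID` environment variables are assumed to be set.

```bash
# Hypothetical helper: update memory $1 only if its digest still equals $2.
# $3 is the new content as a JSON string literal, including its quotes.
# Exit codes (hypothetical): 0 updated, 2 conflict, 1 any other failure.
update_if_unchanged() {
  local body http_code
  body=$(printf '{"content": %s, "precondition": {"type": "content_sha256", "content_sha256": "%s"}}' "$3" "$2")

  # Discard the response body and capture only the HTTP status code.
  http_code=$(curl -sS -o /dev/null -w '%{http_code}' \
      "https://bedrock.$AWS_REGION.amazonaws.com/anthropic/v1/memory_stores/$MEMORY_STORE_ID/memories/$1" \
      -H 'Content-Type: application/json' \
      -H 'anthropic-version: 2026-10-21' \
      -H 'anthropic-beta: managed-agents-2026-04-01' \
      --aws-sigv4 "aws:amz:$AWS_REGION:bedrock" \
      --user "$AWS_ACCESS_KEY_ID:$AWS_SECRET_ACCESS_KEY" \
      -H "x-amz-security-token: $AWS_SESSION_TOKEN" \
      -d "$body") || return 1

  case "$http_code" in
    200) return 0 ;;
    409) return 2 ;;
    *) return 1 ;;
  esac
}
```

On a conflict, a client would typically read the memory again, reapply its change, and retry with the new digest.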

### Returns

- `BetaManagedAgentsMemory object`

  A text document at a path inside a memory store.

  `content` is `null` when the response uses `view=basic`. `content_size_bytes` and `content_sha256` are always set, so you can detect changes without fetching the content. To retrieve, update, or delete a memory, pass its ID, which stays the same when its path changes.

  See the [memory guide](https://platform.claude.com/docs/en/managed-agents/memory?sdk=http#view-and-edit-memories) to learn more about working with memories.

  - `type: "memory"`

  - `id: string`

    The unique ID of the memory (`mem_...`). It stays the same when the memory's path changes.

    To retrieve, update, or delete the memory, pass this ID.

  - `content_sha256: string`

    Lowercase hex SHA-256 digest of the UTF-8 `content` bytes (64 characters). The server applies no normalization, so clients can compute the same hash locally for staleness checks and as the value for a `content_sha256` precondition on update. Always populated, regardless of `view`.

  - `content_size_bytes: number`

    The size of the memory's `content` in UTF-8 bytes. It is set regardless of `view`.

    format: int32

  - `created_at: string`

    When this memory was created, in RFC 3339 format.

    format: date-time

  - `memory_store_id: string`

    ID of the memory store this memory belongs to (a `memstore_...` value).

  - `memory_version_id: string`

    The ID of the memory version that holds the memory's current content (`memver_...`).

    Memory versions don't have a flag that marks the latest one. To find the current version, compare each version's ID with this field.

    See the [memory guide](https://platform.claude.com/docs/en/managed-agents/memory?sdk=http#audit-memory-changes) to learn more about memory versions.

  - `path: string`

    Hierarchical path of the memory within the store, e.g. `/projects/foo/notes.md`. Always starts with `/`. Paths are case-sensitive and unique within a store. Maximum 1,024 bytes.

  - `updated_at: string`

    When the memory was last changed, in RFC 3339 format.

    To find out who made the change, look at `created_by` on the memory version that `memory_version_id` references.

    format: date-time

  - `content: optional string or null`

    The memory's UTF-8 text content, or `null` when the response uses `view=basic`.

    The maximum size is 100 kB (102,400 bytes).

### Example

```bash
# The empty body omits both content and path, so both keep their current values.
curl "https://bedrock.$AWS_REGION.amazonaws.com/anthropic/v1/memory_stores/$MEMORY_STORE_ID/memories/$MEMORY_ID" \
    -H 'Content-Type: application/json' \
    -H 'anthropic-version: 2026-10-21' \
    -H 'anthropic-beta: managed-agents-2026-04-01' \
    --aws-sigv4 "aws:amz:$AWS_REGION:bedrock" \
    --user "$AWS_ACCESS_KEY_ID:$AWS_SECRET_ACCESS_KEY" \
    -H "x-amz-security-token: $AWS_SESSION_TOKEN" \
    -d '{}'
```
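
To rename a memory without touching its content, send only `path`. A minimal sketch follows. The function name `rename_memory` is hypothetical, the new path is assumed to contain no `"` or `\` characters that would need JSON escaping, and the AWS and `MEMORY_STORE_ID` environment variables are assumed to be set.

```bash
# Hypothetical helper: move memory $1 to path $2. The memory keeps its id.
# Assumes $2 needs no JSON escaping.
rename_memory() {
  curl "https://bedrock.$AWS_REGION.amazonaws.com/anthropic/v1/memory_stores/$MEMORY_STORE_ID/memories/$1" \
      -H 'Content-Type: application/json' \
      -H 'anthropic-version: 2026-10-21' \
      -H 'anthropic-beta: managed-agents-2026-04-01' \
      --aws-sigv4 "aws:amz:$AWS_REGION:bedrock" \
      --user "$AWS_ACCESS_KEY_ID:$AWS_SECRET_ACCESS_KEY" \
      -H "x-amz-security-token: $AWS_SESSION_TOKEN" \
      -d "$(printf '{"path": "%s"}' "$2")"
}
```

For example: `rename_memory "$MEMORY_ID" /projects/foo/notes.md`.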

#### Response (200)

```json
{
  "id": "id",
  "content_sha256": "content_sha256",
  "content_size_bytes": 0,
  "created_at": "2019-12-27T18:11:19.117Z",
  "memory_store_id": "memory_store_id",
  "memory_version_id": "memory_version_id",
  "path": "path",
  "type": "memory",
  "updated_at": "2019-12-27T18:11:19.117Z",
  "content": "content"
}
```

## Delete a Memory

**DELETE** `/anthropic/v1/memory_stores/{memory_store_id}/memories/{memory_id}`

Deletes a memory, either unconditionally or only if its content digest matches an expected value.

### Path parameters

- `memory_store_id: string`

  The ID of the memory store that holds the memory (`memstore_...`).

- `memory_id: string`

  The ID of the memory to delete (`mem_...`).

### Query parameters

- `expected_content_sha256: optional string`

  Delete the memory only if its current `content_sha256` equals this value, given as 64 lowercase hexadecimal characters. Omit it to delete unconditionally. If the hashes differ, the request fails with HTTP status 409 and nothing is deleted.
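
A conditional delete can be sketched as follows. The function name `delete_if_unchanged` and its exit codes are hypothetical, and the AWS and `MEMORY_STORE_ID` environment variables are assumed to be set.

```bash
# Hypothetical helper: delete memory $1 only if its digest still equals $2.
# Exit codes (hypothetical): 0 deleted, 2 conflict, 1 any other failure.
delete_if_unchanged() {
  local http_code

  # Refuse to send a request unless $2 is 64 lowercase hexadecimal characters.
  printf '%s\n' "$2" | LC_ALL=C grep -Eqx '[a-f0-9]{64}' || return 1

  # Discard the response body and capture only the HTTP status code.
  http_code=$(curl -sS -o /dev/null -w '%{http_code}' -X DELETE \
      "https://bedrock.$AWS_REGION.amazonaws.com/anthropic/v1/memory_stores/$MEMORY_STORE_ID/memories/$1?expected_content_sha256=$2" \
      -H 'anthropic-version: 2026-10-21' \
      -H 'anthropic-beta: managed-agents-2026-04-01' \
      --aws-sigv4 "aws:amz:$AWS_REGION:bedrock" \
      --user "$AWS_ACCESS_KEY_ID:$AWS_SECRET_ACCESS_KEY" \
      -H "x-amz-security-token: $AWS_SESSION_TOKEN") || return 1

  case "$http_code" in
    200) return 0 ;;
    409) return 2 ;;
    *) return 1 ;;
  esac
}
```

The format check runs first so that an empty or malformed digest never reaches a destructive request.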

### Headers

- `"anthropic-version": optional string`

  The version of the Claude API you want to use.

  See [API versioning](https://platform.claude.com/docs/en/api/versioning?sdk=http) for details and the version history.

- `"anthropic-beta": optional array of AnthropicBeta`

  This endpoint is in beta: although the header is listed as optional, requests must send `managed-agents-2026-04-01` in it.

  - `string`

  - `"computer-use-2024-10-22"`

  - `"computer-use-2025-01-24"`

  - `"output-128k-2025-02-19"`

  - `"mcp-client-2025-04-04"`

  - `"mcp-client-2025-11-20"`

  - `"dev-full-thinking-2025-05-14"`

  - `"interleaved-thinking-2025-05-14"`

  - `"code-execution-2025-05-22"`

  - `"context-1m-2025-08-07"`

  - `"context-management-2025-06-27"`

  - `"model-context-window-exceeded-2025-08-26"`

  - `"fast-mode-2026-02-01"`

  - `"output-300k-2026-03-24"`

  - `"user-profiles-2026-03-24"`

  - `"user-profiles-2026-08-18"`

  - `"user-profiles-2026-09-04"`

  - `"advisor-tool-2026-03-01"`

  - `"managed-agents-2026-04-01"`

  - `"dreaming-2026-04-21"`

  - `"thinking-token-count-2026-05-13"`

  - `"server-side-fallback-2026-06-01"`

  - `"server-side-fallback-2026-07-01"`

  - `"fallback-credit-2026-06-01"`

  - `"fallback-credit-2026-07-01"`

  - `"agent-memory-2026-07-22"`

  - `"mid-conversation-tool-changes-2026-07-01"`

  - `"compact-2026-01-12"`

  - `"computer-use-2025-11-24"`

  - `"mcp-tunnels-2026-06-22"`

  - `"structured-outputs-2025-11-13"`

  - `"task-budgets-2026-03-13"`

  - `"thinking-display-updates-2026-08-18"`

  - `"mid-conversation-output-config-2026-07-01"`

  - `"thinking-binding-controls-2026-08-01"`

  - `"mid-conversation-system-clear-at-2026-08-21"`

  - `"compact-2026-09-04"`

  - `"inline-tools-2026-09-15"`

  - `"mcp-client-2026-09-15"`

  - `"ce-plugins-2026-09-01"`

  - `"spend-limit-reads-2026-09-26"`

  - `"telemetry-destinations-2026-08-11"`

  - `"webhooks-2026-10-07"`

  - `"admin-user-sign-out-2026-10-08"`

  - `"message-threads-2026-08-12"`

  - `"analytics-usage-cost-2026-08-24"`

  - `"experimental-claude-tag-2026-10-21"`

  - `"admin-ip-allowlist-2026-10-22"`

  - `"ce-claude-code-managed-settings-2026-10-06"`

  - `"ce-connectors-2026-09-16"`

  - `"ce-project-tags-2026-10-09"`

  - `"efs-2026-10-01"`

  - `"google-managed-data-controls-2026-09-01"`

  - `"mcp-client-2026-11-21"`

  - `"platform-efs-attestation-2026-11-05"`

  - `"resumption-2026-10-08"`

  - `"thinking-display-titles-2026-12-01"`

  - `"user-profiles-billing-2026-10-01"`

### Returns

- `BetaManagedAgentsDeletedMemory object`

  The confirmation that [Delete a Memory](https://platform.claude.com/docs/en/api/beta/memory_stores/memories/delete?sdk=http) returns.

  Deleting a memory doesn't delete its versions. [List Memory Versions](https://platform.claude.com/docs/en/api/beta/memory_stores/memory_versions/list?sdk=http) returns them while they are retained: each version is kept for at least the version retention period after it was written, unless the store itself is deleted.

  See the [memory guide](https://platform.claude.com/docs/en/managed-agents/memory?sdk=http#audit-memory-changes) to learn more about how long versions are kept.

  - `type: "memory_deleted"`

  - `memory_id: string`

    ID of the deleted memory (a `mem_...` value).

  - `id: string`

    **Deprecated**: Use `memory_id` instead.

    ID of the deleted memory (a `mem_...` value).

### Example

```bash
# Delete unconditionally: no expected_content_sha256 is passed.
curl "https://bedrock.$AWS_REGION.amazonaws.com/anthropic/v1/memory_stores/$MEMORY_STORE_ID/memories/$MEMORY_ID" \
    -X DELETE \
    -H 'anthropic-version: 2026-10-21' \
    -H 'anthropic-beta: managed-agents-2026-04-01' \
    --aws-sigv4 "aws:amz:$AWS_REGION:bedrock" \
    --user "$AWS_ACCESS_KEY_ID:$AWS_SECRET_ACCESS_KEY" \
    -H "x-amz-security-token: $AWS_SESSION_TOKEN"
```

#### Response (200)

```json
{
  "id": "id",
  "memory_id": "memory_id",
  "type": "memory_deleted"
}
```