---
title: Memories
url: https://platform.claude.com/docs/en/api/beta/memory_stores/memories
---

# Memories

See the [Amazon Bedrock version](/docs/en/api/http/beta/bedrock/memory_stores/memories.md) of this page.

## Create a Memory

**POST** `/v1/memory_stores/{memory_store_id}/memories`

Creates a memory at the given `path` in a memory store.

### Path parameters

- `memory_store_id: string`

  The ID of the memory store to create the memory in (`memstore_...`).

### Query parameters

- `view: optional BetaManagedAgentsMemoryView`

  Whether a `memory` or `memory_version` in the response includes its `content`. Defaults to `full` on retrieve operations and to `basic` on list, create, and update operations.

  With `full`, list operations return at most 20 items per page.

  - `"basic"`

    Return the object with `content` set to `null`. The `content_size_bytes` and `content_sha256` fields remain populated, so sync clients can diff without fetching content.

  - `"full"`

    Return the object with `content` populated. On list endpoints, `view=full` caps `limit` at 20.
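
Because create defaults to `basic`, the response omits the text you just stored unless you ask for it. A minimal sketch of requesting `view=full`, assuming the host and headers from this page's examples; the function name `create_memory_full` is hypothetical.

```bash
# Hypothetical helper: create a memory and ask for the stored content back.
# $1 is a JSON body with "content" and "path", already escaped by the caller.
create_memory_full() {
  # The URL is quoted so the shell doesn't treat "?" as a glob character.
  curl -sS "https://api.anthropic.com/v1/memory_stores/$MEMORY_STORE_ID/memories?view=full" \
      -H 'Content-Type: application/json' \
      -H 'anthropic-version: 2026-10-21' \
      -H 'anthropic-beta: agent-memory-2026-07-22' \
      -H "Authorization: Bearer $ANTHROPIC_API_KEY" \
      -d "$1"
}
```

For example, `create_memory_full '{"content": "", "path": "/projects/foo/notes.md"}'` would create an empty memory.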

### Headers

- `"anthropic-version": optional string`

  The version of the Claude API you want to use.

  Read more about [versioning and our version history](https://platform.claude.com/docs/en/api/versioning?sdk=http).

- `"anthropic-beta": optional array of AnthropicBeta`

  This endpoint is in beta: requests must send `agent-memory-2026-07-22` or `managed-agents-2026-04-01` in this header.

  - `string`

  - `"computer-use-2024-10-22"`

  - `"computer-use-2025-01-24"`

  - `"output-128k-2025-02-19"`

  - `"mcp-client-2025-04-04"`

  - `"mcp-client-2025-11-20"`

  - `"dev-full-thinking-2025-05-14"`

  - `"interleaved-thinking-2025-05-14"`

  - `"code-execution-2025-05-22"`

  - `"context-1m-2025-08-07"`

  - `"context-management-2025-06-27"`

  - `"model-context-window-exceeded-2025-08-26"`

  - `"fast-mode-2026-02-01"`

  - `"output-300k-2026-03-24"`

  - `"user-profiles-2026-03-24"`

  - `"user-profiles-2026-08-18"`

  - `"user-profiles-2026-09-04"`

  - `"advisor-tool-2026-03-01"`

  - `"managed-agents-2026-04-01"`

  - `"dreaming-2026-04-21"`

  - `"thinking-token-count-2026-05-13"`

  - `"server-side-fallback-2026-06-01"`

  - `"server-side-fallback-2026-07-01"`

  - `"fallback-credit-2026-06-01"`

  - `"fallback-credit-2026-07-01"`

  - `"agent-memory-2026-07-22"`

  - `"mid-conversation-tool-changes-2026-07-01"`

  - `"compact-2026-01-12"`

  - `"computer-use-2025-11-24"`

  - `"mcp-tunnels-2026-06-22"`

  - `"structured-outputs-2025-11-13"`

  - `"task-budgets-2026-03-13"`

  - `"thinking-display-updates-2026-08-18"`

  - `"mid-conversation-output-config-2026-07-01"`

  - `"thinking-binding-controls-2026-08-01"`

  - `"mid-conversation-system-clear-at-2026-08-21"`

  - `"compact-2026-09-04"`

  - `"inline-tools-2026-09-15"`

  - `"mcp-client-2026-09-15"`

  - `"ce-plugins-2026-09-01"`

  - `"spend-limit-reads-2026-09-26"`

  - `"telemetry-destinations-2026-08-11"`

  - `"webhooks-2026-10-07"`

  - `"admin-user-sign-out-2026-10-08"`

  - `"message-threads-2026-08-12"`

  - `"analytics-usage-cost-2026-08-24"`

  - `"experimental-claude-tag-2026-10-21"`

  - `"admin-ip-allowlist-2026-10-22"`

  - `"ce-claude-code-managed-settings-2026-10-06"`

  - `"ce-connectors-2026-09-16"`

  - `"ce-project-tags-2026-10-09"`

  - `"efs-2026-10-01"`

  - `"google-managed-data-controls-2026-09-01"`

  - `"mcp-client-2026-11-21"`

  - `"platform-efs-attestation-2026-11-05"`

  - `"resumption-2026-10-08"`

  - `"thinking-display-titles-2026-12-01"`

  - `"user-profiles-billing-2026-10-01"`

- `"anthropic-workspace-id": optional string`

  Optional header to select the Workspace for this request. The value is a Workspace ID (for example, `wrkspc_011CZkZaBF1tNoB5wlCeusgy`).

  Only needed for credentials that can act on more than one Workspace. A credential that belongs to a specific Workspace may omit it; if sent, it must match that Workspace.
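
The headers above can be collected in one wrapper so that every call sends the required beta value and sends the Workspace header only when it is needed. This is a sketch: the header values come from this page's examples, while the function name `memory_curl` and the variable `ANTHROPIC_WORKSPACE_ID` are hypothetical.

```bash
# Hypothetical wrapper: run curl with the headers the memory endpoints expect.
# Any arguments (URL, -d body, and so on) are passed through to curl.
memory_curl() {
  # ANTHROPIC_WORKSPACE_ID is an assumed variable name. The header is added
  # only when it is set, since single-Workspace credentials may omit it.
  if [ -n "${ANTHROPIC_WORKSPACE_ID:-}" ]; then
    set -- -H "anthropic-workspace-id: $ANTHROPIC_WORKSPACE_ID" "$@"
  fi
  curl -sS \
      -H 'Content-Type: application/json' \
      -H 'anthropic-version: 2026-10-21' \
      -H 'anthropic-beta: agent-memory-2026-07-22' \
      -H "Authorization: Bearer $ANTHROPIC_API_KEY" \
      "$@"
}
```

You could send `managed-agents-2026-04-01` as the beta value instead; either one satisfies the requirement.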

### Body parameters

- `content: string or null`

  The UTF-8 text content of the new memory. Pass `""` to create an empty memory.

  The maximum size is 100 kB (102,400 bytes).

- `path: string`

  The path of the new memory, such as `/projects/foo/notes.md`. Paths are case-sensitive.

  A path starts with `/` and has 1 to 20 segments. A segment can't be empty and can't be `.` or `..`. A path can't contain control characters, format characters, or the line and paragraph separators U+2028 and U+2029. It must be in Unicode Normalization Form C and at most 1,024 bytes long.

  minLength: 2, maxLength: 1024, pattern: `^(/[^/ ]+)+$`
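
Some of these rules can be checked before sending a request. The sketch below is a partial client-side check with hypothetical function names. It doesn't test format characters, U+2028, U+2029, Normalization Form C, or the `pattern` constraint, so the server's validation remains the authority.

```bash
# Hypothetical, partial check of a memory path. Returns 0 if it looks valid.
valid_memory_path() {
  # Must start with "/".
  case $1 in
    /*) ;;
    *) return 1 ;;
  esac
  # Reject empty segments ("//" or a trailing "/") and control characters.
  case $1 in
    *//* | */ | *[[:cntrl:]]*) return 1 ;;
  esac
  # Appending "/" lets one pattern also catch "." or ".." as the last segment.
  case $1/ in
    */./* | */../*) return 1 ;;
  esac
  # The length limit is in bytes, so count with wc -c.
  bytes=$(( $(printf '%s' "$1" | wc -c) ))
  [ "$bytes" -le 1024 ] || return 1
  # With no empty segments, the number of slashes equals the segment count.
  segments=$(( $(printf '%s' "$1" | tr -cd '/' | wc -c) ))
  [ "$segments" -le 20 ]
}

# Hypothetical check that the file in $1 fits the 102,400-byte content limit.
valid_memory_size() {
  [ "$(( $(wc -c < "$1") ))" -le 102400 ]
}
```

With these checks, `/projects/foo/notes.md` passes, while `notes.md`, `/projects/`, and `/a/../b` are rejected.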

### Returns

- `BetaManagedAgentsMemory object`

  A text document at a path inside a memory store.

  `content` is `null` when the response uses `view=basic`. `content_size_bytes` and `content_sha256` are always set, so you can detect changes without fetching the content. To retrieve, update, or delete a memory, pass its ID, which stays the same when its path changes.

  See the [memory guide](https://platform.claude.com/docs/en/managed-agents/memory?sdk=http#view-and-edit-memories) to learn more about working with memories.

  - `type: "memory"`

  - `id: string`

    The unique ID of the memory (`mem_...`). It stays the same when the memory's path changes.

    To retrieve, update, or delete the memory, pass this ID.

  - `content_sha256: string`

    The SHA-256 digest of the UTF-8 `content` bytes, as 64 lowercase hex characters. The server applies no normalization, so clients can compute the same hash locally for staleness checks and as the value for a `content_sha256` precondition on update. Always populated, regardless of `view`.

  - `content_size_bytes: number`

    The size of the memory's `content` in UTF-8 bytes. It is set regardless of `view`.

    format: int32

  - `created_at: string`

    When this memory was created, in RFC 3339 format.

    format: date-time

  - `memory_store_id: string`

    The ID of the memory store that holds this memory (`memstore_...`).

  - `memory_version_id: string`

    The ID of the memory version that holds the memory's current content (`memver_...`).

    Memory versions don't have a flag that marks the latest one. To find it, compare each version's ID with this field.

    See the [memory guide](https://platform.claude.com/docs/en/managed-agents/memory?sdk=http#audit-memory-changes) to learn more about memory versions.

  - `path: string`

    Hierarchical path of the memory within the store, e.g. `/projects/foo/notes.md`. Always starts with `/`. Paths are case-sensitive and unique within a store. Maximum 1,024 bytes.

  - `updated_at: string`

    When the memory was last changed, in RFC 3339 format.

    To find out who made the change, look at `created_by` on the memory version that `memory_version_id` references.

    format: date-time

  - `content: optional string or null`

    The memory's UTF-8 text content, or `null` when the response uses `view=basic`.

    The maximum size is 100 kB (102,400 bytes).
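
Since the server applies no normalization, `content_sha256` and `content_size_bytes` should be reproducible from a local UTF-8 file. A minimal sketch, assuming GNU `sha256sum` is available (on macOS, `shasum -a 256` prints the same digest); the function names are hypothetical.

```bash
# Hypothetical helper: the expected content_sha256 for the file in $1.
# sha256sum prints "<digest>  -" for stdin, so keep only the first field.
local_content_sha256() {
  sha256sum < "$1" | cut -d ' ' -f 1
}

# Hypothetical helper: the expected content_size_bytes for the file in $1.
# wc -c counts bytes, not characters; the arithmetic strips any padding.
local_content_size_bytes() {
  printf '%s\n' "$(( $(wc -c < "$1") ))"
}
```

The file must match the uploaded text byte for byte. A trailing newline or a different line ending changes the digest.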

### Example

```bash
curl https://api.anthropic.com/v1/memory_stores/$MEMORY_STORE_ID/memories \
    -H 'Content-Type: application/json' \
    -H 'anthropic-version: 2026-10-21' \
    -H 'anthropic-beta: agent-memory-2026-07-22' \
    -H "Authorization: Bearer $ANTHROPIC_API_KEY" \
    -d '{
          "content": "content",
          "path": "/P"
        }'
```

#### Response (200)

```json
{
  "id": "id",
  "content_sha256": "content_sha256",
  "content_size_bytes": 0,
  "created_at": "2019-12-27T18:11:19.117Z",
  "memory_store_id": "memory_store_id",
  "memory_version_id": "memory_version_id",
  "path": "path",
  "type": "memory",
  "updated_at": "2019-12-27T18:11:19.117Z",
  "content": "content"
}
```

### Example (Claude Platform on AWS)

```bash
curl https://aws-external-anthropic.$AWS_REGION.api.aws/v1/memory_stores/$MEMORY_STORE_ID/memories \
    -H 'Content-Type: application/json' \
    -H 'anthropic-version: 2026-10-21' \
    -H 'anthropic-beta: agent-memory-2026-07-22' \
    --aws-sigv4 "aws:amz:$AWS_REGION:aws-external-anthropic" \
    --user "$AWS_ACCESS_KEY_ID:$AWS_SECRET_ACCESS_KEY" \
    -H "x-amz-security-token: $AWS_SESSION_TOKEN" \
    -H "anthropic-workspace-id: $ANTHROPIC_AWS_WORKSPACE_ID" \
    -d '{
          "content": "content",
          "path": "/P"
        }'
```

### Example (Google Cloud, Anthropic managed)

```bash
curl https://claude.googleapis.com/v1/projects/$ANTHROPIC_GOOGLE_CLOUD_PROJECT/locations/global/workspaces/$ANTHROPIC_GOOGLE_CLOUD_WORKSPACE_ID/invoke/v1/memory_stores/$MEMORY_STORE_ID/memories \
    -H 'Content-Type: application/json' \
    -H 'anthropic-version: 2026-10-21' \
    -H 'anthropic-beta: agent-memory-2026-07-22' \
    -H "Authorization: Bearer $(gcloud auth application-default print-access-token)" \
    -d '{
          "content": "content",
          "path": "/P"
        }'
```

## List Memories

**GET** `/v1/memory_stores/{memory_store_id}/memories`

Lists the memories in a memory store, one page at a time.

### Path parameters

- `memory_store_id: string`

  The ID of the memory store to list memories from (`memstore_...`).

### Query parameters

- `depth: optional number`

  How far below `path_prefix` to list. Defaults to `0`, which lists every memory below the prefix.

  Pass `1` to list only the direct children. Deeper memories are then grouped into `memory_prefix` items.

  format: int32, maximum: 1

- `limit: optional number`

  The maximum number of items to return per page, from 1 to 100. Defaults to 20.

  With `view=full`, a page holds at most 20 items. `memory` and `memory_prefix` items both count toward the limit.

  format: int32

- `page: optional string`

  The `next_page` value from a previous response, to get the next page. Omit it to get the first page.

- `path_prefix: optional string`

  Return only memories whose path starts with this prefix, such as `/notes/`. This value appears in request URLs. Do not include secrets or personally identifiable information.

  Omit `path_prefix` to list the whole store. The prefix must end with `/` and matches whole segments, so `/notes/` matches `/notes/todo.md` but not `/notes-archive/todo.md`.

- `view: optional BetaManagedAgentsMemoryView`

  Whether each memory in the response includes `content`. Defaults to `basic`, which sets it to `null`.

  With `full`, a page holds at most 20 items.

  - `"basic"`

    Return the object with `content` set to `null`. The `content_size_bytes` and `content_sha256` fields remain populated, so sync clients can diff without fetching content.

  - `"full"`

    Return the object with `content` populated. On list endpoints, `view=full` caps `limit` at 20.
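
Combining `path_prefix` with `depth=1` lists a store one directory level at a time. The sketch below assumes the host and headers from this page's examples and uses hypothetical function names; `matches_prefix` only mirrors the documented matching rule locally.

```bash
# Hypothetical helper: list the direct children of the prefix in $1.
list_children() {
  # The prefix must end with "/".
  case $1 in
    */) ;;
    *) echo 'path_prefix must end with /' >&2; return 1 ;;
  esac
  # -G sends the URL-encoded data as a query string on a GET request.
  curl -sS -G "https://api.anthropic.com/v1/memory_stores/$MEMORY_STORE_ID/memories" \
      --data-urlencode "path_prefix=$1" \
      --data-urlencode 'depth=1' \
      --data-urlencode 'limit=100' \
      -H 'anthropic-version: 2026-10-21' \
      -H 'anthropic-beta: agent-memory-2026-07-22' \
      -H "Authorization: Bearer $ANTHROPIC_API_KEY"
}

# Hypothetical helper: does the path in $2 fall under the prefix in $1?
# The trailing "/" in the prefix is what limits the match to whole segments.
matches_prefix() {
  case $2 in
    "$1"*) return 0 ;;
    *) return 1 ;;
  esac
}
```

To go one level deeper, pass the `path` of a returned `memory_prefix` item to `list_children`.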

### Headers

- `"anthropic-version": optional string`

  The version of the Claude API you want to use.

  Read more about [versioning and our version history](https://platform.claude.com/docs/en/api/versioning?sdk=http).

- `"anthropic-beta": optional array of AnthropicBeta`

  This endpoint is in beta: requests must send `agent-memory-2026-07-22` or `managed-agents-2026-04-01` in this header.

  - `string`

  - `"computer-use-2024-10-22"`

  - `"computer-use-2025-01-24"`

  - `"output-128k-2025-02-19"`

  - `"mcp-client-2025-04-04"`

  - `"mcp-client-2025-11-20"`

  - `"dev-full-thinking-2025-05-14"`

  - `"interleaved-thinking-2025-05-14"`

  - `"code-execution-2025-05-22"`

  - `"context-1m-2025-08-07"`

  - `"context-management-2025-06-27"`

  - `"model-context-window-exceeded-2025-08-26"`

  - `"fast-mode-2026-02-01"`

  - `"output-300k-2026-03-24"`

  - `"user-profiles-2026-03-24"`

  - `"user-profiles-2026-08-18"`

  - `"user-profiles-2026-09-04"`

  - `"advisor-tool-2026-03-01"`

  - `"managed-agents-2026-04-01"`

  - `"dreaming-2026-04-21"`

  - `"thinking-token-count-2026-05-13"`

  - `"server-side-fallback-2026-06-01"`

  - `"server-side-fallback-2026-07-01"`

  - `"fallback-credit-2026-06-01"`

  - `"fallback-credit-2026-07-01"`

  - `"agent-memory-2026-07-22"`

  - `"mid-conversation-tool-changes-2026-07-01"`

  - `"compact-2026-01-12"`

  - `"computer-use-2025-11-24"`

  - `"mcp-tunnels-2026-06-22"`

  - `"structured-outputs-2025-11-13"`

  - `"task-budgets-2026-03-13"`

  - `"thinking-display-updates-2026-08-18"`

  - `"mid-conversation-output-config-2026-07-01"`

  - `"thinking-binding-controls-2026-08-01"`

  - `"mid-conversation-system-clear-at-2026-08-21"`

  - `"compact-2026-09-04"`

  - `"inline-tools-2026-09-15"`

  - `"mcp-client-2026-09-15"`

  - `"ce-plugins-2026-09-01"`

  - `"spend-limit-reads-2026-09-26"`

  - `"telemetry-destinations-2026-08-11"`

  - `"webhooks-2026-10-07"`

  - `"admin-user-sign-out-2026-10-08"`

  - `"message-threads-2026-08-12"`

  - `"analytics-usage-cost-2026-08-24"`

  - `"experimental-claude-tag-2026-10-21"`

  - `"admin-ip-allowlist-2026-10-22"`

  - `"ce-claude-code-managed-settings-2026-10-06"`

  - `"ce-connectors-2026-09-16"`

  - `"ce-project-tags-2026-10-09"`

  - `"efs-2026-10-01"`

  - `"google-managed-data-controls-2026-09-01"`

  - `"mcp-client-2026-11-21"`

  - `"platform-efs-attestation-2026-11-05"`

  - `"resumption-2026-10-08"`

  - `"thinking-display-titles-2026-12-01"`

  - `"user-profiles-billing-2026-10-01"`

- `"anthropic-workspace-id": optional string`

  Optional header to select the Workspace for this request. The value is a Workspace ID (for example, `wrkspc_011CZkZaBF1tNoB5wlCeusgy`).

  Only needed for credentials that can act on more than one Workspace. A credential that belongs to a specific Workspace may omit it; if sent, it must match that Workspace.

### Returns

- `data: optional array of BetaManagedAgentsMemoryListItem`

  One page of results. Each item is either a `memory` object or, when `depth` is `1`, a `memory_prefix` rollup marker. Items are returned in a stable, server-defined order.

  - `BetaManagedAgentsMemory object`

    A text document at a path inside a memory store.

    `content` is `null` when the response uses `view=basic`. `content_size_bytes` and `content_sha256` are always set, so you can detect changes without fetching the content. To retrieve, update, or delete a memory, pass its ID, which stays the same when its path changes.

    See the [memory guide](https://platform.claude.com/docs/en/managed-agents/memory?sdk=http#view-and-edit-memories) to learn more about working with memories.

    - `type: "memory"`

    - `id: string`

      The unique ID of the memory (`mem_...`). It stays the same when the memory's path changes.

      To retrieve, update, or delete the memory, pass this ID.

    - `content_sha256: string`

      The SHA-256 digest of the UTF-8 `content` bytes, as 64 lowercase hex characters. The server applies no normalization, so clients can compute the same hash locally for staleness checks and as the value for a `content_sha256` precondition on update. Always populated, regardless of `view`.

    - `content_size_bytes: number`

      The size of the memory's `content` in UTF-8 bytes. It is set regardless of `view`.

      format: int32

    - `created_at: string`

      When this memory was created, in RFC 3339 format.

      format: date-time

    - `memory_store_id: string`

      The ID of the memory store that holds this memory (`memstore_...`).

    - `memory_version_id: string`

      The ID of the memory version that holds the memory's current content (`memver_...`).

      Memory versions don't have a flag that marks the latest one. To find it, compare each version's ID with this field.

      See the [memory guide](https://platform.claude.com/docs/en/managed-agents/memory?sdk=http#audit-memory-changes) to learn more about memory versions.

    - `path: string`

      Hierarchical path of the memory within the store, e.g. `/projects/foo/notes.md`. Always starts with `/`. Paths are case-sensitive and unique within a store. Maximum 1,024 bytes.

    - `updated_at: string`

      When the memory was last changed, in RFC 3339 format.

      To find out who made the change, look at `created_by` on the memory version that `memory_version_id` references.

      format: date-time

    - `content: optional string or null`

      The memory's UTF-8 text content, or `null` when the response uses `view=basic`.

      The maximum size is 100 kB (102,400 bytes).

  - `BetaManagedAgentsMemoryPrefix object`

    A directory marker that [List Memories](https://platform.claude.com/docs/en/api/beta/memory_stores/memories/list?sdk=http) returns instead of the memories below the requested `depth`.

    It stands for one or more memories whose paths start with `path`. It isn't a stored object and doesn't have an ID. Each marker counts toward the page `limit`.

    - `type: "memory_prefix"`

    - `path: string`

      The rolled-up path prefix, including a trailing `/` (e.g. `/projects/foo/`). Pass this value as `path_prefix` on a subsequent list call to drill into the directory.

- `next_page: optional string or null`

  The value to pass as `page` to get the next page, or `null` if there are no more results.
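
To read a whole store, feed each `next_page` value back as `page` until it is `null`. One way to sketch that loop follows; the function name `list_all_pages` is hypothetical, and the `sed` extraction assumes the page token contains no JSON escape sequences.

```bash
# Hypothetical helper: print the JSON body of every page of results.
list_all_pages() {
  page=''
  while :; do
    # Omit "page" on the first request.
    set -- --data-urlencode 'limit=100'
    if [ -n "$page" ]; then
      set -- "$@" --data-urlencode "page=$page"
    fi
    # -f makes curl exit non-zero on HTTP errors, which stops the loop.
    body=$(curl -sS -f -G "https://api.anthropic.com/v1/memory_stores/$MEMORY_STORE_ID/memories" "$@" \
        -H 'anthropic-version: 2026-10-21' \
        -H 'anthropic-beta: agent-memory-2026-07-22' \
        -H "Authorization: Bearer $ANTHROPIC_API_KEY") || return 1
    printf '%s\n' "$body"
    # Assumption: the token has no escapes. A null next_page yields no match.
    page=$(printf '%s\n' "$body" |
        sed -n 's/.*"next_page"[[:space:]]*:[[:space:]]*"\([^"]*\)".*/\1/p')
    [ -n "$page" ] || break
  done
}
```

A real JSON parser such as `jq` is a sturdier choice than `sed` if one is available.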

### Example

```bash
curl https://api.anthropic.com/v1/memory_stores/$MEMORY_STORE_ID/memories \
    -H 'anthropic-version: 2026-10-21' \
    -H 'anthropic-beta: agent-memory-2026-07-22' \
    -H "Authorization: Bearer $ANTHROPIC_API_KEY"
```

#### Response (200)

```json
{
  "data": [
    {
      "id": "mem_011CZkZ9X2dpNyB6YbtxvB6e",
      "content_sha256": "ba7936d94c84d948a2232088f78228f175df6a8353b2d5bc9228eee5794a0024",
      "content_size_bytes": 28,
      "created_at": "2026-03-15T10:00:00Z",
      "memory_store_id": "memstore_01Wf3kQ8tZxB2mVr7HcJ4aNd",
      "memory_version_id": "memver_011CZkZBJq5dWxk9fVLNcPht",
      "path": "/preferences/formatting.md",
      "type": "memory",
      "updated_at": "2026-03-15T10:00:00Z",
      "content": null
    }
  ],
  "next_page": "page_MjAyNS0wNS0xNFQwMDowMDowMFo="
}
```

### Example (Claude Platform on AWS)

```bash
curl https://aws-external-anthropic.$AWS_REGION.api.aws/v1/memory_stores/$MEMORY_STORE_ID/memories \
    -H 'anthropic-version: 2026-10-21' \
    -H 'anthropic-beta: agent-memory-2026-07-22' \
    --aws-sigv4 "aws:amz:$AWS_REGION:aws-external-anthropic" \
    --user "$AWS_ACCESS_KEY_ID:$AWS_SECRET_ACCESS_KEY" \
    -H "x-amz-security-token: $AWS_SESSION_TOKEN" \
    -H "anthropic-workspace-id: $ANTHROPIC_AWS_WORKSPACE_ID"
```

### Example (Google Cloud, Anthropic managed)

```bash
curl https://claude.googleapis.com/v1/projects/$ANTHROPIC_GOOGLE_CLOUD_PROJECT/locations/global/workspaces/$ANTHROPIC_GOOGLE_CLOUD_WORKSPACE_ID/invoke/v1/memory_stores/$MEMORY_STORE_ID/memories \
    -H 'anthropic-version: 2026-10-21' \
    -H 'anthropic-beta: agent-memory-2026-07-22' \
    -H "Authorization: Bearer $(gcloud auth application-default print-access-token)"
```

## Retrieve a Memory

**GET** `/v1/memory_stores/{memory_store_id}/memories/{memory_id}`

Retrieves a single memory by its ID.

### Path parameters

- `memory_store_id: string`

  The ID of the memory store that holds the memory (`memstore_...`).

- `memory_id: string`

  The ID of the memory to retrieve (`mem_...`).

### Query parameters

- `view: optional BetaManagedAgentsMemoryView`

  Whether a `memory` or `memory_version` in the response includes its `content`. Defaults to `full` on retrieve operations and to `basic` on list, create, and update operations.

  With `full`, list operations return at most 20 items per page.

  - `"basic"`

    Return the object with `content` set to `null`. The `content_size_bytes` and `content_sha256` fields remain populated, so sync clients can diff without fetching content.

  - `"full"`

    Return the object with `content` populated. On list endpoints, `view=full` caps `limit` at 20.
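
A sync client can retrieve with `view=basic` and compare digests before downloading any content. A minimal sketch, assuming GNU `sha256sum` and the host and headers from this page's examples; the function name `needs_sync` and its exit codes are hypothetical.

```bash
# Hypothetical helper: compare memory $1 with the local file $2.
# Exit codes (chosen for this sketch): 0 = differs, 1 = identical, 2 = error.
needs_sync() {
  # view=basic overrides the retrieve default of full, so content is null.
  body=$(curl -sS -f "https://api.anthropic.com/v1/memory_stores/$MEMORY_STORE_ID/memories/$1?view=basic" \
      -H 'anthropic-version: 2026-10-21' \
      -H 'anthropic-beta: agent-memory-2026-07-22' \
      -H "Authorization: Bearer $ANTHROPIC_API_KEY") || return 2
  # Extract the 64-character digest from the response.
  remote_hash=$(printf '%s\n' "$body" |
      sed -n 's/.*"content_sha256"[[:space:]]*:[[:space:]]*"\([a-f0-9]\{64\}\)".*/\1/p')
  [ -n "$remote_hash" ] || return 2
  local_hash=$(sha256sum < "$2" | cut -d ' ' -f 1)
  [ "$remote_hash" != "$local_hash" ]
}
```

When the digests differ, retrieve the memory again without `view=basic` to get its content.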

### Headers

- `"anthropic-version": optional string`

  The version of the Claude API you want to use.

  Read more about [versioning and our version history](https://platform.claude.com/docs/en/api/versioning?sdk=http).

- `"anthropic-beta": optional array of AnthropicBeta`

  This endpoint is in beta: requests must send `agent-memory-2026-07-22` or `managed-agents-2026-04-01` in this header.

  - `string`

  - `"computer-use-2024-10-22"`

  - `"computer-use-2025-01-24"`

  - `"output-128k-2025-02-19"`

  - `"mcp-client-2025-04-04"`

  - `"mcp-client-2025-11-20"`

  - `"dev-full-thinking-2025-05-14"`

  - `"interleaved-thinking-2025-05-14"`

  - `"code-execution-2025-05-22"`

  - `"context-1m-2025-08-07"`

  - `"context-management-2025-06-27"`

  - `"model-context-window-exceeded-2025-08-26"`

  - `"fast-mode-2026-02-01"`

  - `"output-300k-2026-03-24"`

  - `"user-profiles-2026-03-24"`

  - `"user-profiles-2026-08-18"`

  - `"user-profiles-2026-09-04"`

  - `"advisor-tool-2026-03-01"`

  - `"managed-agents-2026-04-01"`

  - `"dreaming-2026-04-21"`

  - `"thinking-token-count-2026-05-13"`

  - `"server-side-fallback-2026-06-01"`

  - `"server-side-fallback-2026-07-01"`

  - `"fallback-credit-2026-06-01"`

  - `"fallback-credit-2026-07-01"`

  - `"agent-memory-2026-07-22"`

  - `"mid-conversation-tool-changes-2026-07-01"`

  - `"compact-2026-01-12"`

  - `"computer-use-2025-11-24"`

  - `"mcp-tunnels-2026-06-22"`

  - `"structured-outputs-2025-11-13"`

  - `"task-budgets-2026-03-13"`

  - `"thinking-display-updates-2026-08-18"`

  - `"mid-conversation-output-config-2026-07-01"`

  - `"thinking-binding-controls-2026-08-01"`

  - `"mid-conversation-system-clear-at-2026-08-21"`

  - `"compact-2026-09-04"`

  - `"inline-tools-2026-09-15"`

  - `"mcp-client-2026-09-15"`

  - `"ce-plugins-2026-09-01"`

  - `"spend-limit-reads-2026-09-26"`

  - `"telemetry-destinations-2026-08-11"`

  - `"webhooks-2026-10-07"`

  - `"admin-user-sign-out-2026-10-08"`

  - `"message-threads-2026-08-12"`

  - `"analytics-usage-cost-2026-08-24"`

  - `"experimental-claude-tag-2026-10-21"`

  - `"admin-ip-allowlist-2026-10-22"`

  - `"ce-claude-code-managed-settings-2026-10-06"`

  - `"ce-connectors-2026-09-16"`

  - `"ce-project-tags-2026-10-09"`

  - `"efs-2026-10-01"`

  - `"google-managed-data-controls-2026-09-01"`

  - `"mcp-client-2026-11-21"`

  - `"platform-efs-attestation-2026-11-05"`

  - `"resumption-2026-10-08"`

  - `"thinking-display-titles-2026-12-01"`

  - `"user-profiles-billing-2026-10-01"`

- `"anthropic-workspace-id": optional string`

  Optional header to select the Workspace for this request. The value is a Workspace ID (for example, `wrkspc_011CZkZaBF1tNoB5wlCeusgy`).

  Only needed for credentials that can act on more than one Workspace. A credential that belongs to a specific Workspace may omit it; if sent, it must match that Workspace.

### Returns

- `BetaManagedAgentsMemory object`

  A text document at a path inside a memory store.

  `content` is `null` when the response uses `view=basic`. `content_size_bytes` and `content_sha256` are always set, so you can detect changes without fetching the content. To retrieve, update, or delete a memory, pass its ID, which stays the same when its path changes.

  See the [memory guide](https://platform.claude.com/docs/en/managed-agents/memory?sdk=http#view-and-edit-memories) to learn more about working with memories.

  - `type: "memory"`

  - `id: string`

    The unique ID of the memory (`mem_...`). It stays the same when the memory's path changes.

    To retrieve, update, or delete the memory, pass this ID.

  - `content_sha256: string`

    The SHA-256 digest of the UTF-8 `content` bytes, as 64 lowercase hex characters. The server applies no normalization, so clients can compute the same hash locally for staleness checks and as the value for a `content_sha256` precondition on update. Always populated, regardless of `view`.

  - `content_size_bytes: number`

    The size of the memory's `content` in UTF-8 bytes. It is set regardless of `view`.

    format: int32

  - `created_at: string`

    When this memory was created, in RFC 3339 format.

    format: date-time

  - `memory_store_id: string`

    The ID of the memory store that holds this memory (`memstore_...`).

  - `memory_version_id: string`

    The ID of the memory version that holds the memory's current content (`memver_...`).

    Memory versions don't have a flag that marks the latest one. To find it, compare each version's ID with this field.

    See the [memory guide](https://platform.claude.com/docs/en/managed-agents/memory?sdk=http#audit-memory-changes) to learn more about memory versions.

  - `path: string`

    Hierarchical path of the memory within the store, e.g. `/projects/foo/notes.md`. Always starts with `/`. Paths are case-sensitive and unique within a store. Maximum 1,024 bytes.

  - `updated_at: string`

    When the memory was last changed, in RFC 3339 format.

    To find out who made the change, look at `created_by` on the memory version that `memory_version_id` references.

    format: date-time

  - `content: optional string or null`

    The memory's UTF-8 text content, or `null` when the response uses `view=basic`.

    The maximum size is 100 kB (102,400 bytes).
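
The `memory_version_id` comparison described above can be sketched as follows. It assumes you already have the memory's version IDs, one per line; the function name and the sample IDs are hypothetical.

```bash
# Hypothetical helper: read version IDs from stdin and label the one that
# equals $1, the memory_version_id from the retrieved memory.
mark_current_version() {
  while IFS= read -r version_id; do
    if [ "$version_id" = "$1" ]; then
      printf '%s current\n' "$version_id"
    else
      printf '%s\n' "$version_id"
    fi
  done
}
```

For example, `printf 'memver_a\nmemver_b\n' | mark_current_version memver_b` labels only `memver_b` as current.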

### Example

```bash
curl https://api.anthropic.com/v1/memory_stores/$MEMORY_STORE_ID/memories/$MEMORY_ID \
    -H 'anthropic-version: 2026-10-21' \
    -H 'anthropic-beta: agent-memory-2026-07-22' \
    -H "Authorization: Bearer $ANTHROPIC_API_KEY"
```

#### Response (200)

```json
{
  "id": "id",
  "content_sha256": "content_sha256",
  "content_size_bytes": 0,
  "created_at": "2019-12-27T18:11:19.117Z",
  "memory_store_id": "memory_store_id",
  "memory_version_id": "memory_version_id",
  "path": "path",
  "type": "memory",
  "updated_at": "2019-12-27T18:11:19.117Z",
  "content": "content"
}
```

### Example (Claude Platform on AWS)

```bash
curl https://aws-external-anthropic.$AWS_REGION.api.aws/v1/memory_stores/$MEMORY_STORE_ID/memories/$MEMORY_ID \
    -H 'anthropic-version: 2026-10-21' \
    -H 'anthropic-beta: agent-memory-2026-07-22' \
    --aws-sigv4 "aws:amz:$AWS_REGION:aws-external-anthropic" \
    --user "$AWS_ACCESS_KEY_ID:$AWS_SECRET_ACCESS_KEY" \
    -H "x-amz-security-token: $AWS_SESSION_TOKEN" \
    -H "anthropic-workspace-id: $ANTHROPIC_AWS_WORKSPACE_ID"
```

### Example (Google Cloud, Anthropic managed)

```bash
curl https://claude.googleapis.com/v1/projects/$ANTHROPIC_GOOGLE_CLOUD_PROJECT/locations/global/workspaces/$ANTHROPIC_GOOGLE_CLOUD_WORKSPACE_ID/invoke/v1/memory_stores/$MEMORY_STORE_ID/memories/$MEMORY_ID \
    -H 'anthropic-version: 2026-10-21' \
    -H 'anthropic-beta: agent-memory-2026-07-22' \
    -H "Authorization: Bearer $(gcloud auth application-default print-access-token)"
```

## Update a Memory

**POST** `/v1/memory_stores/{memory_store_id}/memories/{memory_id}`

Updates a memory's content, its path, or both.

### Path parameters

- `memory_store_id: string`

  The ID of the memory store that holds the memory (`memstore_...`).

- `memory_id: string`

  The ID of the memory to update (`mem_...`).

### Query parameters

- `view: optional BetaManagedAgentsMemoryView`

  Whether a `memory` or `memory_version` in the response includes its `content`. Defaults to `full` on retrieve operations and to `basic` on list, create, and update operations.

  With `full`, list operations return at most 20 items per page.

  - `"basic"`

    Return the object with `content` set to `null`. The `content_size_bytes` and `content_sha256` fields remain populated, so sync clients can diff without fetching content.

  - `"full"`

    Return the object with `content` populated. On list endpoints, `view=full` caps `limit` at 20.

### Headers

- `"anthropic-version": optional string`

  The version of the Claude API you want to use.

  Read more about [versioning and our version history](https://platform.claude.com/docs/en/api/versioning?sdk=http).

- `"anthropic-beta": optional array of AnthropicBeta`

  This endpoint is in beta: requests must send `agent-memory-2026-07-22` or `managed-agents-2026-04-01` in this header.

  - `string`

  - `"computer-use-2024-10-22"`

  - `"computer-use-2025-01-24"`

  - `"output-128k-2025-02-19"`

  - `"mcp-client-2025-04-04"`

  - `"mcp-client-2025-11-20"`

  - `"dev-full-thinking-2025-05-14"`

  - `"interleaved-thinking-2025-05-14"`

  - `"code-execution-2025-05-22"`

  - `"context-1m-2025-08-07"`

  - `"context-management-2025-06-27"`

  - `"model-context-window-exceeded-2025-08-26"`

  - `"fast-mode-2026-02-01"`

  - `"output-300k-2026-03-24"`

  - `"user-profiles-2026-03-24"`

  - `"user-profiles-2026-08-18"`

  - `"user-profiles-2026-09-04"`

  - `"advisor-tool-2026-03-01"`

  - `"managed-agents-2026-04-01"`

  - `"dreaming-2026-04-21"`

  - `"thinking-token-count-2026-05-13"`

  - `"server-side-fallback-2026-06-01"`

  - `"server-side-fallback-2026-07-01"`

  - `"fallback-credit-2026-06-01"`

  - `"fallback-credit-2026-07-01"`

  - `"agent-memory-2026-07-22"`

  - `"mid-conversation-tool-changes-2026-07-01"`

  - `"compact-2026-01-12"`

  - `"computer-use-2025-11-24"`

  - `"mcp-tunnels-2026-06-22"`

  - `"structured-outputs-2025-11-13"`

  - `"task-budgets-2026-03-13"`

  - `"thinking-display-updates-2026-08-18"`

  - `"mid-conversation-output-config-2026-07-01"`

  - `"thinking-binding-controls-2026-08-01"`

  - `"mid-conversation-system-clear-at-2026-08-21"`

  - `"compact-2026-09-04"`

  - `"inline-tools-2026-09-15"`

  - `"mcp-client-2026-09-15"`

  - `"ce-plugins-2026-09-01"`

  - `"spend-limit-reads-2026-09-26"`

  - `"telemetry-destinations-2026-08-11"`

  - `"webhooks-2026-10-07"`

  - `"admin-user-sign-out-2026-10-08"`

  - `"message-threads-2026-08-12"`

  - `"analytics-usage-cost-2026-08-24"`

  - `"experimental-claude-tag-2026-10-21"`

  - `"admin-ip-allowlist-2026-10-22"`

  - `"ce-claude-code-managed-settings-2026-10-06"`

  - `"ce-connectors-2026-09-16"`

  - `"ce-project-tags-2026-10-09"`

  - `"efs-2026-10-01"`

  - `"google-managed-data-controls-2026-09-01"`

  - `"mcp-client-2026-11-21"`

  - `"platform-efs-attestation-2026-11-05"`

  - `"resumption-2026-10-08"`

  - `"thinking-display-titles-2026-12-01"`

  - `"user-profiles-billing-2026-10-01"`

- `"anthropic-workspace-id": optional string`

  Optional header to select the Workspace for this request. The value is a Workspace ID (for example, `wrkspc_011CZkZaBF1tNoB5wlCeusgy`).

  Only needed for credentials that can act on more than one Workspace. A credential that belongs to a specific Workspace may omit it; if sent, it must match that Workspace.

### Body parameters

- `content: optional string or null`

  New UTF-8 text content for the memory. Maximum 100 kB (102,400 bytes). Omit to leave the content unchanged (e.g., for a rename-only update).

- `path: optional string or null`

  The new path of the memory. Setting it renames the memory. Omit it to keep the current path.

  The memory keeps its `id`. A path starts with `/` and has 1 to 20 segments. A segment can't be empty and can't be `.` or `..`. A path can't contain control characters, format characters, or the line and paragraph separators U+2028 and U+2029. It must be in Unicode Normalization Form C and at most 1,024 bytes long. Paths are case-sensitive.

  minLength: 2, maxLength: 1024, pattern: `^(/[^/ ]+)+$`

- `precondition: optional BetaManagedAgentsPrecondition`

  The condition that the memory must meet for the update to apply. Omit it to update unconditionally.

  If the condition fails, the request fails with HTTP status 409.

  - `type: "content_sha256"`

  - `content_sha256: optional string`

    Expected `content_sha256` of the stored memory (64 lowercase hexadecimal characters). Typically the `content_sha256` returned by a prior read or list call. Because the server applies no content normalization, clients can also compute this locally as the SHA-256 of the UTF-8 content bytes.

    pattern: `^[a-f0-9]{64}$`
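
The body parameters above support two common cases: a write that applies only if nobody else changed the memory, and a rename that leaves the content alone. The sketch below assumes the host and headers from this page's examples, treats any 2xx status as success and a 409 as a conflict, and uses hypothetical function names and exit codes.

```bash
# Hypothetical helper: replace the content of memory $1 only if its stored
# digest still equals $2. $3 is a JSON string literal, including its quotes.
# Exit codes (chosen for this sketch): 0 = updated, 1 = conflict, 2 = error.
update_if_unchanged() {
  # -o discards the body; -w prints only the HTTP status code.
  http_code=$(curl -sS -o /dev/null -w '%{http_code}' \
      "https://api.anthropic.com/v1/memory_stores/$MEMORY_STORE_ID/memories/$1" \
      -H 'Content-Type: application/json' \
      -H 'anthropic-version: 2026-10-21' \
      -H 'anthropic-beta: agent-memory-2026-07-22' \
      -H "Authorization: Bearer $ANTHROPIC_API_KEY" \
      -d "{\"content\": $3, \"precondition\": {\"type\": \"content_sha256\", \"content_sha256\": \"$2\"}}") || return 2
  case $http_code in
    2??) return 0 ;;
    409) return 1 ;; # A failed precondition returns HTTP status 409.
    *) return 2 ;;
  esac
}

# Hypothetical helper: rename memory $1 to path $2 without touching content.
# Assumption: $2 has no quotes or backslashes that need JSON escaping.
rename_memory() {
  curl -sS "https://api.anthropic.com/v1/memory_stores/$MEMORY_STORE_ID/memories/$1" \
      -H 'Content-Type: application/json' \
      -H 'anthropic-version: 2026-10-21' \
      -H 'anthropic-beta: agent-memory-2026-07-22' \
      -H "Authorization: Bearer $ANTHROPIC_API_KEY" \
      -d "{\"path\": \"$2\"}"
}
```

After a conflict, a typical next step is to retrieve the memory again, reapply your change to the current content, and retry with the new `content_sha256`.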

### Returns

- `BetaManagedAgentsMemory object`

  A text document at a path inside a memory store.

  `content` is `null` when the response uses `view=basic`. `content_size_bytes` and `content_sha256` are always set, so you can detect changes without fetching the content. To retrieve, update, or delete a memory, pass its ID, which stays the same when its path changes.

  See the [memory guide](https://platform.claude.com/docs/en/managed-agents/memory?sdk=http#view-and-edit-memories) to learn more about working with memories.

  - `type: "memory"`

  - `id: string`

    The unique ID of the memory (`mem_...`). It stays the same when the memory's path changes.

    To retrieve, update, or delete the memory, pass this ID.

  - `content_sha256: string`

    Lowercase hex SHA-256 digest of the UTF-8 `content` bytes (64 characters). The server applies no normalization, so clients can compute the same hash locally for staleness checks and as the value for a `content_sha256` precondition on update. Always populated, regardless of `view`.

  - `content_size_bytes: number`

    The size of the memory's `content` in UTF-8 bytes. It is set regardless of `view`.

    format: int32

  - `created_at: string`

    When this memory was created, in RFC 3339 format.

    format: date-time

  - `memory_store_id: string`

    ID of the memory store this memory belongs to (a `memstore_...` value).

  - `memory_version_id: string`

    The ID of the memory version that holds the memory's current content (`memver_...`).

    Memory versions don't have a flag that marks the latest one. To identify it, compare each version's ID with this field.

    See the [memory guide](https://platform.claude.com/docs/en/managed-agents/memory?sdk=http#audit-memory-changes) to learn more about memory versions.

  - `path: string`

    The hierarchical path of the memory within the store, such as `/projects/foo/notes.md`. It always starts with `/` and is at most 1,024 bytes long. Paths are case-sensitive and unique within a store.

  - `updated_at: string`

    When the memory was last changed, in RFC 3339 format.

    To find out who made the change, look at `created_by` on the memory version that `memory_version_id` references.

    format: date-time

  - `content: optional string or null`

    The memory's UTF-8 text content, or `null` when the response uses `view=basic`.

    The maximum size is 100 kB (102,400 bytes).
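
Because the server doesn't normalize content, a local copy can be compared with `content_sha256` without downloading `content`. This sketch assumes `sha256sum` is available and that the local file holds exactly the UTF-8 bytes that were stored. `local_sha256` and `is_stale` are hypothetical names.

```bash
# Hypothetical helper: lowercase hex SHA-256 of a file's raw bytes.
local_sha256() {
  sha256sum < "$1" | cut -d ' ' -f 1
}

# Hypothetical helper: succeeds when the local file differs from the server copy.
# $1 is the local file and $2 is content_sha256 from the response.
is_stale() {
  [ "$(local_sha256 "$1")" != "$2" ]
}

local_copy=$(mktemp)
printf 'hello' > "$local_copy"   # printf adds no trailing newline
local_sha256 "$local_copy"
# 2cf24dba5fb0a30e26e83b2ac5b9e29e1b161e5c1fa7425e73043362938b9824
```

Any byte difference changes the hash, including a trailing newline added by `echo` or an editor.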

### Example

```bash
curl https://api.anthropic.com/v1/memory_stores/$MEMORY_STORE_ID/memories/$MEMORY_ID \
    -H 'Content-Type: application/json' \
    -H 'anthropic-version: 2026-10-21' \
    -H 'anthropic-beta: agent-memory-2026-07-22' \
    -H "Authorization: Bearer $ANTHROPIC_API_KEY" \
    -d '{}'
```

#### Response (200)

```json
{
  "id": "id",
  "content_sha256": "content_sha256",
  "content_size_bytes": 0,
  "created_at": "2019-12-27T18:11:19.117Z",
  "memory_store_id": "memory_store_id",
  "memory_version_id": "memory_version_id",
  "path": "path",
  "type": "memory",
  "updated_at": "2019-12-27T18:11:19.117Z",
  "content": "content"
}
```
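
The example request above sends an empty body. A conditional content update might look like the following sketch. `update_body` and `update_memory` are hypothetical helpers, and the sketch assumes the new content contains no characters that need JSON escaping (quotes, backslashes, or control characters).

```bash
# Hypothetical helper: builds the JSON body from new content ($1) and the expected hash ($2).
# Assumption: $1 needs no JSON escaping; use a JSON encoder for arbitrary text.
update_body() {
  printf '{"content": "%s", "precondition": {"type": "content_sha256", "content_sha256": "%s"}}' "$1" "$2"
}

# Hypothetical helper: sends the update and asks for content in the response (view=full).
update_memory() {
  curl "https://api.anthropic.com/v1/memory_stores/${MEMORY_STORE_ID}/memories/${MEMORY_ID}?view=full" \
      -H 'Content-Type: application/json' \
      -H 'anthropic-version: 2026-10-21' \
      -H 'anthropic-beta: agent-memory-2026-07-22' \
      -H "Authorization: Bearer $ANTHROPIC_API_KEY" \
      -d "$(update_body "$1" "$2")"
}

# Usage, with the hash taken from a prior read or list call:
# update_memory 'new text' "$EXPECTED_SHA256"
```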

### Example (Claude Platform on AWS)

```bash
curl https://aws-external-anthropic.$AWS_REGION.api.aws/v1/memory_stores/$MEMORY_STORE_ID/memories/$MEMORY_ID \
    -H 'Content-Type: application/json' \
    -H 'anthropic-version: 2026-10-21' \
    -H 'anthropic-beta: agent-memory-2026-07-22' \
    --aws-sigv4 "aws:amz:$AWS_REGION:aws-external-anthropic" \
    --user "$AWS_ACCESS_KEY_ID:$AWS_SECRET_ACCESS_KEY" \
    -H "x-amz-security-token: $AWS_SESSION_TOKEN" \
    -H "anthropic-workspace-id: $ANTHROPIC_AWS_WORKSPACE_ID" \
    -d '{}'
```

### Example (Google Cloud, Anthropic managed)

```bash
curl https://claude.googleapis.com/v1/projects/$ANTHROPIC_GOOGLE_CLOUD_PROJECT/locations/global/workspaces/$ANTHROPIC_GOOGLE_CLOUD_WORKSPACE_ID/invoke/v1/memory_stores/$MEMORY_STORE_ID/memories/$MEMORY_ID \
    -H 'Content-Type: application/json' \
    -H 'anthropic-version: 2026-10-21' \
    -H 'anthropic-beta: agent-memory-2026-07-22' \
    -H "Authorization: Bearer $(gcloud auth application-default print-access-token)" \
    -d '{}'
```

## Delete a Memory

**DELETE** `/v1/memory_stores/{memory_store_id}/memories/{memory_id}`

Delete a memory from a memory store.

### Path parameters

- `memory_store_id: string`

  The ID of the memory store that holds the memory (`memstore_...`).

- `memory_id: string`

  The ID of the memory to delete (`mem_...`).

### Query parameters

- `expected_content_sha256: optional string`

  Delete the memory only if its current `content_sha256` equals this value, given as 64 lowercase hexadecimal characters. Omit it to delete unconditionally.

  If the hashes differ, the request fails with HTTP status 409 and nothing is deleted.
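
A conditional delete could be wrapped as in this sketch, which branches on the HTTP status. `delete_if_unchanged` is a hypothetical helper, and its return codes are an assumption made for illustration.

```bash
# Hypothetical helper: deletes the memory only if its hash still equals $1.
# Assumed return codes: 0 deleted, 1 conflict (409), 2 any other status.
delete_if_unchanged() {
  local status
  status=$(curl -s -o /dev/null -w '%{http_code}' \
      "https://api.anthropic.com/v1/memory_stores/${MEMORY_STORE_ID}/memories/${MEMORY_ID}?expected_content_sha256=$1" \
      -X DELETE \
      -H 'anthropic-version: 2026-10-21' \
      -H 'anthropic-beta: agent-memory-2026-07-22' \
      -H "Authorization: Bearer $ANTHROPIC_API_KEY")
  case $status in
    200) echo 'deleted' ;;
    409) echo 'conflict; nothing was deleted' >&2; return 1 ;;
    *)   echo "unexpected status: $status" >&2; return 2 ;;
  esac
}

# Usage, with the hash taken from a prior read or list call:
# delete_if_unchanged "$EXPECTED_SHA256"
```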

### Headers

- `"anthropic-version": optional string`

  The version of the Claude API you want to use.

  Read more about versioning and our version history [here](https://platform.claude.com/docs/en/api/versioning?sdk=http).

- `"anthropic-beta": optional array of AnthropicBeta`

  This endpoint is in beta: requests must send `agent-memory-2026-07-22` or `managed-agents-2026-04-01` in this header.

  - `string`

  - `"computer-use-2024-10-22"`

  - `"computer-use-2025-01-24"`

  - `"output-128k-2025-02-19"`

  - `"mcp-client-2025-04-04"`

  - `"mcp-client-2025-11-20"`

  - `"dev-full-thinking-2025-05-14"`

  - `"interleaved-thinking-2025-05-14"`

  - `"code-execution-2025-05-22"`

  - `"context-1m-2025-08-07"`

  - `"context-management-2025-06-27"`

  - `"model-context-window-exceeded-2025-08-26"`

  - `"fast-mode-2026-02-01"`

  - `"output-300k-2026-03-24"`

  - `"user-profiles-2026-03-24"`

  - `"user-profiles-2026-08-18"`

  - `"user-profiles-2026-09-04"`

  - `"advisor-tool-2026-03-01"`

  - `"managed-agents-2026-04-01"`

  - `"dreaming-2026-04-21"`

  - `"thinking-token-count-2026-05-13"`

  - `"server-side-fallback-2026-06-01"`

  - `"server-side-fallback-2026-07-01"`

  - `"fallback-credit-2026-06-01"`

  - `"fallback-credit-2026-07-01"`

  - `"agent-memory-2026-07-22"`

  - `"mid-conversation-tool-changes-2026-07-01"`

  - `"compact-2026-01-12"`

  - `"computer-use-2025-11-24"`

  - `"mcp-tunnels-2026-06-22"`

  - `"structured-outputs-2025-11-13"`

  - `"task-budgets-2026-03-13"`

  - `"thinking-display-updates-2026-08-18"`

  - `"mid-conversation-output-config-2026-07-01"`

  - `"thinking-binding-controls-2026-08-01"`

  - `"mid-conversation-system-clear-at-2026-08-21"`

  - `"compact-2026-09-04"`

  - `"inline-tools-2026-09-15"`

  - `"mcp-client-2026-09-15"`

  - `"ce-plugins-2026-09-01"`

  - `"spend-limit-reads-2026-09-26"`

  - `"telemetry-destinations-2026-08-11"`

  - `"webhooks-2026-10-07"`

  - `"admin-user-sign-out-2026-10-08"`

  - `"message-threads-2026-08-12"`

  - `"analytics-usage-cost-2026-08-24"`

  - `"experimental-claude-tag-2026-10-21"`

  - `"admin-ip-allowlist-2026-10-22"`

  - `"ce-claude-code-managed-settings-2026-10-06"`

  - `"ce-connectors-2026-09-16"`

  - `"ce-project-tags-2026-10-09"`

  - `"efs-2026-10-01"`

  - `"google-managed-data-controls-2026-09-01"`

  - `"mcp-client-2026-11-21"`

  - `"platform-efs-attestation-2026-11-05"`

  - `"resumption-2026-10-08"`

  - `"thinking-display-titles-2026-12-01"`

  - `"user-profiles-billing-2026-10-01"`

- `"anthropic-workspace-id": optional string`

  Optional header to select the Workspace for this request. The value is a Workspace ID (for example, `wrkspc_011CZkZaBF1tNoB5wlCeusgy`).

  Only needed for credentials that can act on more than one Workspace. A credential that belongs to a specific Workspace may omit it; if sent, it must match that Workspace.

### Returns

- `BetaManagedAgentsDeletedMemory object`

  The confirmation that [Delete a Memory](https://platform.claude.com/docs/en/api/beta/memory_stores/memories/delete?sdk=http) returns.

  Deleting a memory doesn't delete its versions. [List Memory Versions](https://platform.claude.com/docs/en/api/beta/memory_stores/memory_versions/list?sdk=http) returns them while they are retained: each version is kept for at least the version retention period after it was written, unless the store itself is deleted.

  See the [memory guide](https://platform.claude.com/docs/en/managed-agents/memory?sdk=http#audit-memory-changes) to learn more about how long versions are kept.

  - `type: "memory_deleted"`

  - `memory_id: string`

    ID of the deleted memory (a `mem_...` value).

  - `id: string`

    **Deprecated**: Use `memory_id` instead.

    ID of the deleted memory (a `mem_...` value).

### Example

```bash
curl https://api.anthropic.com/v1/memory_stores/$MEMORY_STORE_ID/memories/$MEMORY_ID \
    -X DELETE \
    -H 'anthropic-version: 2026-10-21' \
    -H 'anthropic-beta: agent-memory-2026-07-22' \
    -H "Authorization: Bearer $ANTHROPIC_API_KEY"
```

#### Response (200)

```json
{
  "id": "id",
  "memory_id": "memory_id",
  "type": "memory_deleted"
}
```

### Example (Claude Platform on AWS)

```bash
curl https://aws-external-anthropic.$AWS_REGION.api.aws/v1/memory_stores/$MEMORY_STORE_ID/memories/$MEMORY_ID \
    -X DELETE \
    -H 'anthropic-version: 2026-10-21' \
    -H 'anthropic-beta: agent-memory-2026-07-22' \
    --aws-sigv4 "aws:amz:$AWS_REGION:aws-external-anthropic" \
    --user "$AWS_ACCESS_KEY_ID:$AWS_SECRET_ACCESS_KEY" \
    -H "x-amz-security-token: $AWS_SESSION_TOKEN" \
    -H "anthropic-workspace-id: $ANTHROPIC_AWS_WORKSPACE_ID"
```

### Example (Google Cloud, Anthropic managed)

```bash
curl https://claude.googleapis.com/v1/projects/$ANTHROPIC_GOOGLE_CLOUD_PROJECT/locations/global/workspaces/$ANTHROPIC_GOOGLE_CLOUD_WORKSPACE_ID/invoke/v1/memory_stores/$MEMORY_STORE_ID/memories/$MEMORY_ID \
    -X DELETE \
    -H 'anthropic-version: 2026-10-21' \
    -H 'anthropic-beta: agent-memory-2026-07-22' \
    -H "Authorization: Bearer $(gcloud auth application-default print-access-token)"
```

## Domain types

### Beta Managed Agents Conflict Error Object

- `BetaManagedAgentsConflictErrorObject object`

  - `type: "conflict_error"`

  - `message: optional string`

### Beta Managed Agents Content SHA256 Precondition

- `BetaManagedAgentsContentSHA256Precondition object`

  A precondition that applies an update only if the memory's current content has the hash in `content_sha256`.

  If the hashes differ, the request fails with HTTP status 409. Retrieve the memory and retry. If the memory already has exactly the requested `content` and `path`, the request succeeds even though the hashes differ.

  - `type: "content_sha256"`

  - `content_sha256: optional string`

    The expected `content_sha256` of the stored memory (64 lowercase hexadecimal characters), typically the value returned by a prior read or list call. Because the server doesn't normalize content, clients can also compute it locally as the SHA-256 of the UTF-8 content bytes.

    pattern: ^[a-f0-9]{64}$
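
The rule above has two ways to succeed: the hashes match, or the memory already has the requested `content` and `path`. This sketch is a local model of that rule, not the server's implementation. `precondition_passes` is a hypothetical name, and `sha256sum` is assumed to be available.

```bash
# Hypothetical model of the documented rule (not the server implementation).
# Arguments: expected_hash stored_content stored_path requested_content requested_path
precondition_passes() {
  local stored_hash
  stored_hash=$(printf '%s' "$2" | sha256sum | cut -d ' ' -f 1)

  # Case 1: the stored content still has the expected hash.
  [ "$stored_hash" = "$1" ] && return 0

  # Case 2: the memory already has the requested content and path.
  [ "$2" = "$4" ] && [ "$3" = "$5" ]
}

old_hash=$(printf 'v1' | sha256sum | cut -d ' ' -f 1)

# Resending an update that already applied passes, even with the old hash.
if precondition_passes "$old_hash" 'v2' /notes.md 'v2' /notes.md; then echo ok; fi
# ok
```

The second case means that resending an update whose response was lost shouldn't fail just because the first attempt already changed the hash.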

### Beta Managed Agents Deleted Memory

- `BetaManagedAgentsDeletedMemory object`

  The confirmation that [Delete a Memory](https://platform.claude.com/docs/en/api/beta/memory_stores/memories/delete?sdk=http) returns.

  Deleting a memory doesn't delete its versions. [List Memory Versions](https://platform.claude.com/docs/en/api/beta/memory_stores/memory_versions/list?sdk=http) returns them while they are retained: each version is kept for at least the version retention period after it was written, unless the store itself is deleted.

  See the [memory guide](https://platform.claude.com/docs/en/managed-agents/memory?sdk=http#audit-memory-changes) to learn more about how long versions are kept.

  - `type: "memory_deleted"`

  - `memory_id: string`

    ID of the deleted memory (a `mem_...` value).

  - `id: string`

    **Deprecated**: Use `memory_id` instead.

    ID of the deleted memory (a `mem_...` value).

### Beta Managed Agents Error Object

- `BetaManagedAgentsErrorObject = BetaInvalidRequestErrorObject or BetaAuthenticationErrorObject or BetaBillingErrorObject or 9 more`

  - `BetaInvalidRequestErrorObject object`

    - `type: "invalid_request_error"`

      The broad category of the error.

      default: invalid_request_error

    - `message: string`

      A human-readable explanation of the error. Its wording can change, so don't match on it.

      default: Invalid request

  - `BetaAuthenticationErrorObject object`

    - `type: "authentication_error"`

      The broad category of the error.

      default: authentication_error

    - `message: string`

      A human-readable explanation of the error. Its wording can change, so don't match on it.

      default: Authentication error

  - `BetaBillingErrorObject object`

    - `type: "billing_error"`

      The broad category of the error.

      default: billing_error

    - `message: string`

      A human-readable explanation of the error. Its wording can change, so don't match on it.

      default: Billing error

  - `BetaPermissionErrorObject object`

    - `type: "permission_error"`

      The broad category of the error.

      default: permission_error

    - `message: string`

      A human-readable explanation of the error. Its wording can change, so don't match on it.

      default: Permission denied

  - `BetaNotFoundErrorObject object`

    - `type: "not_found_error"`

      The broad category of the error.

      default: not_found_error

    - `message: string`

      A human-readable explanation of the error. Its wording can change, so don't match on it.

      default: Not found

  - `BetaRateLimitErrorObject object`

    - `type: "rate_limit_error"`

      The broad category of the error.

      default: rate_limit_error

    - `message: string`

      A human-readable explanation of the error. Its wording can change, so don't match on it.

      default: Rate limited

  - `BetaGatewayTimeoutErrorObject object`

    - `type: "timeout_error"`

      The broad category of the error.

      default: timeout_error

    - `message: string`

      A human-readable explanation of the error. Its wording can change, so don't match on it.

      default: Request timeout

  - `BetaAPIErrorObject object`

    - `type: "api_error"`

      The broad category of the error.

      default: api_error

    - `message: string`

      A human-readable explanation of the error. Its wording can change, so don't match on it.

      default: Internal server error

  - `BetaOverloadedErrorObject object`

    - `type: "overloaded_error"`

      The broad category of the error.

      default: overloaded_error

    - `message: string`

      A human-readable explanation of the error. Its wording can change, so don't match on it.

      default: Overloaded

  - `BetaManagedAgentsMemoryPreconditionFailedErrorObject object`

    The error returned with HTTP status 409 when a request's precondition doesn't hold for the memory's current state, such as `precondition` on an update or `expected_content_sha256` on a delete.

    The error doesn't include the memory's current state. Retrieve the memory to see its current content and `content_sha256` before you retry.

    See the [memory guide](https://platform.claude.com/docs/en/managed-agents/memory?sdk=http#safe-content-edits-optimistic-concurrency) to learn more about safe content edits with content hash preconditions.

    - `type: "memory_precondition_failed_error"`

    - `message: optional string`

  - `BetaManagedAgentsMemoryPathConflictErrorObject object`

    The error returned with HTTP status 409 when you create or rename a memory and the path you give is already used by another memory or overlaps another memory's path.

    Two paths overlap when one is an ancestor of the other, such as `/notes` and `/notes/todo.md`. To free the path, rename or delete the memory that `conflicting_memory_id` references, then retry. To change that memory instead of creating a new one, update it.

    To handle the error in code, use `conflicting_path` and `conflicting_memory_id` instead of `message`.

    - `type: "memory_path_conflict_error"`

    - `conflicting_memory_id: optional string`

      The ID of the memory that blocked the write (`mem_...`), or an empty string if that memory can't be identified.

      If this field is empty, retry the request.

    - `conflicting_path: optional string`

      The path that blocked the write: the requested path, or the path of a memory that is an ancestor or descendant of it.

    - `message: optional string`

  - `BetaManagedAgentsConflictErrorObject object`

    - `type: "conflict_error"`

    - `message: optional string`
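
Because `message` wording can change, a client can branch on `type` instead. In this sketch, `next_step` and the action names it prints are hypothetical. The handling of the two memory-specific errors follows the descriptions above, while the grouping of the other error types is an assumption.

```bash
# Hypothetical helper: maps an error type ($1) to a suggested next step.
# $2 is conflicting_memory_id, used only for path conflicts.
next_step() {
  case $1 in
    memory_precondition_failed_error)
      echo 'retrieve-then-retry' ;;
    memory_path_conflict_error)
      # An empty ID means the blocking memory couldn't be identified.
      if [ -z "${2:-}" ]; then echo 'retry'; else echo "resolve-conflict $2"; fi ;;
    rate_limit_error | overloaded_error | timeout_error | api_error)
      echo 'retry-with-backoff' ;;   # Assumption: treated as transient.
    authentication_error | permission_error | billing_error)
      echo 'check-account' ;;        # Assumption: retrying won't help.
    *)
      echo 'fail' ;;
  esac
}

next_step memory_path_conflict_error mem_example
# resolve-conflict mem_example
```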

### Beta Managed Agents Memory

- `BetaManagedAgentsMemory object`

  A text document at a path inside a memory store.

  `content` is `null` when the response uses `view=basic`. `content_size_bytes` and `content_sha256` are always set, so you can detect changes without fetching the content. To retrieve, update, or delete a memory, pass its ID, which stays the same when its path changes.

  See the [memory guide](https://platform.claude.com/docs/en/managed-agents/memory?sdk=http#view-and-edit-memories) to learn more about working with memories.

  - `type: "memory"`

  - `id: string`

    The unique ID of the memory (`mem_...`). It stays the same when the memory's path changes.

    To retrieve, update, or delete the memory, pass this ID.

  - `content_sha256: string`

    Lowercase hex SHA-256 digest of the UTF-8 `content` bytes (64 characters). The server applies no normalization, so clients can compute the same hash locally for staleness checks and as the value for a `content_sha256` precondition on update. Always populated, regardless of `view`.

  - `content_size_bytes: number`

    The size of the memory's `content` in UTF-8 bytes. It is set regardless of `view`.

    format: int32

  - `created_at: string`

    When this memory was created, in RFC 3339 format.

    format: date-time

  - `memory_store_id: string`

    ID of the memory store this memory belongs to (a `memstore_...` value).

  - `memory_version_id: string`

    The ID of the memory version that holds the memory's current content (`memver_...`).

    Memory versions don't have a flag that marks the latest one. To identify it, compare each version's ID with this field.

    See the [memory guide](https://platform.claude.com/docs/en/managed-agents/memory?sdk=http#audit-memory-changes) to learn more about memory versions.

  - `path: string`

    The hierarchical path of the memory within the store, such as `/projects/foo/notes.md`. It always starts with `/` and is at most 1,024 bytes long. Paths are case-sensitive and unique within a store.

  - `updated_at: string`

    When the memory was last changed, in RFC 3339 format.

    To find out who made the change, look at `created_by` on the memory version that `memory_version_id` references.

    format: date-time

  - `content: optional string or null`

    The memory's UTF-8 text content, or `null` when the response uses `view=basic`.

    The maximum size is 100 kB (102,400 bytes).
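
The comparison against `memory_version_id` can be sketched as follows. `mark_current_version` and the sample IDs are hypothetical, and the sketch assumes the version IDs have already been extracted from the response, one per line.

```bash
# Hypothetical helper: reads version IDs on stdin and marks the one equal to
# the memory's memory_version_id ($1).
mark_current_version() {
  local id
  while IFS= read -r id; do
    if [ "$id" = "$1" ]; then
      printf '%s (current)\n' "$id"
    else
      printf '%s\n' "$id"
    fi
  done
}

# Sample IDs are placeholders.
printf '%s\n' memver_a memver_b | mark_current_version memver_b
# memver_a
# memver_b (current)
```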

### Beta Managed Agents Memory List Item

- `BetaManagedAgentsMemoryListItem = BetaManagedAgentsMemory or BetaManagedAgentsMemoryPrefix`

  One item in a [List Memories](https://platform.claude.com/docs/en/api/beta/memory_stores/memories/list?sdk=http) response: a `memory`, or a `memory_prefix` marker when `depth` is `1`.

  - `BetaManagedAgentsMemory object`

    A text document at a path inside a memory store.

    `content` is `null` when the response uses `view=basic`. `content_size_bytes` and `content_sha256` are always set, so you can detect changes without fetching the content. To retrieve, update, or delete a memory, pass its ID, which stays the same when its path changes.

    See the [memory guide](https://platform.claude.com/docs/en/managed-agents/memory?sdk=http#view-and-edit-memories) to learn more about working with memories.

    - `type: "memory"`

    - `id: string`

      The unique ID of the memory (`mem_...`). It stays the same when the memory's path changes.

      To retrieve, update, or delete the memory, pass this ID.

    - `content_sha256: string`

      Lowercase hex SHA-256 digest of the UTF-8 `content` bytes (64 characters). The server applies no normalization, so clients can compute the same hash locally for staleness checks and as the value for a `content_sha256` precondition on update. Always populated, regardless of `view`.

    - `content_size_bytes: number`

      The size of the memory's `content` in UTF-8 bytes. It is set regardless of `view`.

      format: int32

    - `created_at: string`

      When this memory was created, in RFC 3339 format.

      format: date-time

    - `memory_store_id: string`

      ID of the memory store this memory belongs to (a `memstore_...` value).

    - `memory_version_id: string`

      The ID of the memory version that holds the memory's current content (`memver_...`).

      Memory versions don't have a flag that marks the latest one. To identify it, compare each version's ID with this field.

      See the [memory guide](https://platform.claude.com/docs/en/managed-agents/memory?sdk=http#audit-memory-changes) to learn more about memory versions.

    - `path: string`

      The hierarchical path of the memory within the store, such as `/projects/foo/notes.md`. It always starts with `/` and is at most 1,024 bytes long. Paths are case-sensitive and unique within a store.

    - `updated_at: string`

      When the memory was last changed, in RFC 3339 format.

      To find out who made the change, look at `created_by` on the memory version that `memory_version_id` references.

      format: date-time

    - `content: optional string or null`

      The memory's UTF-8 text content, or `null` when the response uses `view=basic`.

      The maximum size is 100 kB (102,400 bytes).

  - `BetaManagedAgentsMemoryPrefix object`

    A directory marker that [List Memories](https://platform.claude.com/docs/en/api/beta/memory_stores/memories/list?sdk=http) returns instead of the memories below the requested `depth`.

    It stands for one or more memories whose paths start with `path`. It isn't a stored object and doesn't have an ID. Each marker counts toward the page `limit`.

    - `type: "memory_prefix"`

    - `path: string`

      The rolled-up path prefix, including a trailing `/` (e.g. `/projects/foo/`). Pass this value as `path_prefix` on a subsequent list call to drill into the directory.
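
A client can walk a store one level at a time by branching on each item's `type`. In this sketch, `list_level` is a hypothetical stand-in for a list call with `depth` set to `1` and the given `path_prefix`. It returns fixed sample data and ignores pagination, and an empty argument stands for omitting `path_prefix`, which lists the whole store.

```bash
# Hypothetical stand-in for a list call: prints "type path" for each item.
# Assumption: sample data only, no pagination.
list_level() {
  case $1 in
    '')             printf '%s\n' 'memory /readme.md' 'memory_prefix /projects/' ;;
    /projects/)     printf '%s\n' 'memory_prefix /projects/foo/' ;;
    /projects/foo/) printf '%s\n' 'memory /projects/foo/notes.md' ;;
  esac
}

# Prints memory paths and descends into each memory_prefix marker.
# The loop runs in a pipeline subshell, so recursive calls don't share variables.
walk_store() {
  list_level "$1" | while read -r item_type item_path; do
    case $item_type in
      memory)        printf '%s\n' "$item_path" ;;
      memory_prefix) walk_store "$item_path" ;;
    esac
  done
}

walk_store ''
# /readme.md
# /projects/foo/notes.md
```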

### Beta Managed Agents Memory Path Conflict Error Object

- `BetaManagedAgentsMemoryPathConflictErrorObject object`

  The error returned with HTTP status 409 when you create or rename a memory and the path you give is already used by another memory or overlaps another memory's path.

  Two paths overlap when one is an ancestor of the other, such as `/notes` and `/notes/todo.md`. To free the path, rename or delete the memory that `conflicting_memory_id` references, then retry. To change that memory instead of creating a new one, update it.

  To handle the error in code, use `conflicting_path` and `conflicting_memory_id` instead of `message`.

  - `type: "memory_path_conflict_error"`

  - `conflicting_memory_id: optional string`

    The ID of the memory that blocked the write (`mem_...`), or an empty string if that memory can't be identified.

    If this field is empty, retry the request.

  - `conflicting_path: optional string`

    The path that blocked the write: the requested path, or the path of a memory that is an ancestor or descendant of it.

  - `message: optional string`
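
The conflict rule above can be modeled as a comparison on whole segments. `paths_conflict` is a hypothetical helper that sketches the rule locally and assumes both paths are already valid.

```bash
# Hypothetical helper: succeeds when two valid paths are equal or one is an
# ancestor of the other. The quoted prefix is matched literally.
paths_conflict() {
  [ "$1" = "$2" ] && return 0
  case $2 in "$1"/*) return 0 ;; esac   # $1 is an ancestor of $2
  case $1 in "$2"/*) return 0 ;; esac   # $2 is an ancestor of $1
  return 1
}

if paths_conflict /notes /notes/todo.md; then echo conflict; fi
# conflict
```

The `/` after the prefix matters: `/notes` is not an ancestor of `/notes-old`, even though one string starts with the other.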

### Beta Managed Agents Memory Precondition Failed Error Object

- `BetaManagedAgentsMemoryPreconditionFailedErrorObject object`

  The error returned with HTTP status 409 when a request's precondition doesn't hold for the memory's current state, such as `precondition` on an update or `expected_content_sha256` on a delete.

  The error doesn't include the memory's current state. Retrieve the memory to see its current content and `content_sha256` before you retry.

  See the [memory guide](https://platform.claude.com/docs/en/managed-agents/memory?sdk=http#safe-content-edits-optimistic-concurrency) to learn more about safe content edits with content hash preconditions.

  - `type: "memory_precondition_failed_error"`

  - `message: optional string`
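
One way to handle this error is a read-modify-write loop that retrieves the memory again and reapplies the edit before each retry. In this sketch, `retrieve_memory` and `send_update` are hypothetical stand-ins that simulate the store with a local file, and the limit of three attempts is an assumption.

```bash
workdir=$(mktemp -d)
printf 'line 1\n' > "$workdir/stored"   # Simulated stored content.

hash_file() { sha256sum < "$1" | cut -d ' ' -f 1; }

# Hypothetical stand-in: writes the content to $1 and prints content_sha256.
retrieve_memory() { cp "$workdir/stored" "$1"; hash_file "$1"; }

# Hypothetical stand-in: applies file $1 if the stored hash equals $2, prints a status.
send_update() {
  if [ "$(hash_file "$workdir/stored")" = "$2" ]; then
    cp "$1" "$workdir/stored"
    echo 200
  else
    echo 409
  fi
}

# Appends a line, rebuilding the edit from fresh content on every attempt.
append_line() {
  local attempt hash status
  for attempt in 1 2 3; do   # Assumption: three attempts are enough.
    hash=$(retrieve_memory "$workdir/draft")
    printf '%s\n' "$1" >> "$workdir/draft"
    status=$(send_update "$workdir/draft" "$hash")
    case $status in
      200) return 0 ;;
      409) continue ;;   # Assumption: a real client would also check the error type.
      *)   return 1 ;;
    esac
  done
  return 1
}

append_line 'line 2'
cat "$workdir/stored"
# line 1
# line 2
```

Resending the old content with only a refreshed hash would overwrite the other writer's change, which is why the edit is rebuilt inside the loop.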

### Beta Managed Agents Memory Prefix

- `BetaManagedAgentsMemoryPrefix object`

  A directory marker that [List Memories](https://platform.claude.com/docs/en/api/beta/memory_stores/memories/list?sdk=http) returns instead of the memories below the requested `depth`.

  It stands for one or more memories whose paths start with `path`. It isn't a stored object and doesn't have an ID. Each marker counts toward the page `limit`.

  - `type: "memory_prefix"`

  - `path: string`

    The rolled-up path prefix, including a trailing `/` (e.g. `/projects/foo/`). Pass this value as `path_prefix` on a subsequent list call to drill into the directory.

### Beta Managed Agents Memory View

- `BetaManagedAgentsMemoryView = "basic" or "full"`

  Whether a `memory` or `memory_version` in the response includes its `content`. Defaults to `full` on retrieve operations and to `basic` on list, create, and update operations.

  With `full`, list operations return at most 20 items per page.

  - `"basic"`

    Return the object with `content` set to `null`. The `content_size_bytes` and `content_sha256` fields remain populated, so sync clients can diff without fetching content.

  - `"full"`

    Return the object with `content` populated. On list endpoints, `view=full` caps `limit` at 20.

### Beta Managed Agents Precondition

- `BetaManagedAgentsPrecondition object`

  An optional condition on the current state of the memory that must hold for an update to apply. When it is omitted, the update is unconditional. When an update changes `path`, the precondition still refers to the memory's current content, not to the destination path. The only supported variant is currently `content_sha256`.

  - `type: "content_sha256"`

  - `content_sha256: optional string`

    The expected `content_sha256` of the stored memory (64 lowercase hexadecimal characters), typically the value returned by a prior read or list call. Because the server doesn't normalize content, clients can also compute it locally as the SHA-256 of the UTF-8 content bytes.

    pattern: ^[a-f0-9]{64}$
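
For a rename-only update, the body omits `content` and the hash describes the memory being renamed. This sketch builds such a body. `rename_body` is a hypothetical helper that assumes a byte-exact local copy of the content and a new path that needs no JSON escaping.

```bash
# Hypothetical helper: $1 is the new path, $2 is a local copy of the current content.
# Assumption: $1 contains no quotes or backslashes.
rename_body() {
  local hash
  hash=$(sha256sum < "$2" | cut -d ' ' -f 1)
  printf '{"path": "%s", "precondition": {"type": "content_sha256", "content_sha256": "%s"}}\n' "$1" "$hash"
}

current_copy=$(mktemp)
printf 'abc' > "$current_copy"
rename_body /archive/notes.md "$current_copy"
```

The precondition doesn't reserve the destination: a path that is already used still fails with `memory_path_conflict_error`.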