---
title: Memory Stores (Amazon Bedrock)
url: https://platform.claude.com/docs/en/api/beta/bedrock/memory_stores
---

# Memory Stores (Amazon Bedrock)

To set up the client, see [Claude Managed Agents for Amazon Bedrock](https://platform.claude.com/docs/en/managed-agents/amazon-bedrock?sdk=http).

## Create a Memory Store

**POST** `/anthropic/v1/memory_stores`

Creates a memory store, a named container for agent memories.

### Headers

- `"anthropic-version": optional string`

  The version of the Claude API you want to use.

  Read more about [versioning and our version history](https://platform.claude.com/docs/en/api/versioning?sdk=http).

- `"anthropic-beta": optional array of AnthropicBeta`

  This endpoint is in beta: requests must send `managed-agents-2026-04-01` in this header.

  - `string`

  - `"computer-use-2024-10-22"`

  - `"computer-use-2025-01-24"`

  - `"output-128k-2025-02-19"`

  - `"mcp-client-2025-04-04"`

  - `"mcp-client-2025-11-20"`

  - `"dev-full-thinking-2025-05-14"`

  - `"interleaved-thinking-2025-05-14"`

  - `"code-execution-2025-05-22"`

  - `"context-1m-2025-08-07"`

  - `"context-management-2025-06-27"`

  - `"model-context-window-exceeded-2025-08-26"`

  - `"fast-mode-2026-02-01"`

  - `"output-300k-2026-03-24"`

  - `"user-profiles-2026-03-24"`

  - `"user-profiles-2026-08-18"`

  - `"user-profiles-2026-09-04"`

  - `"advisor-tool-2026-03-01"`

  - `"managed-agents-2026-04-01"`

  - `"dreaming-2026-04-21"`

  - `"thinking-token-count-2026-05-13"`

  - `"server-side-fallback-2026-06-01"`

  - `"server-side-fallback-2026-07-01"`

  - `"fallback-credit-2026-06-01"`

  - `"fallback-credit-2026-07-01"`

  - `"agent-memory-2026-07-22"`

  - `"mid-conversation-tool-changes-2026-07-01"`

  - `"compact-2026-01-12"`

  - `"computer-use-2025-11-24"`

  - `"mcp-tunnels-2026-06-22"`

  - `"structured-outputs-2025-11-13"`

  - `"task-budgets-2026-03-13"`

  - `"thinking-display-updates-2026-08-18"`

  - `"mid-conversation-output-config-2026-07-01"`

  - `"thinking-binding-controls-2026-08-01"`

  - `"mid-conversation-system-clear-at-2026-08-21"`

  - `"compact-2026-09-04"`

  - `"inline-tools-2026-09-15"`

  - `"mcp-client-2026-09-15"`

  - `"ce-plugins-2026-09-01"`

  - `"spend-limit-reads-2026-09-26"`

  - `"telemetry-destinations-2026-08-11"`

  - `"webhooks-2026-10-07"`

  - `"admin-user-sign-out-2026-10-08"`

  - `"message-threads-2026-08-12"`

  - `"analytics-usage-cost-2026-08-24"`

  - `"experimental-claude-tag-2026-10-21"`

  - `"admin-ip-allowlist-2026-10-22"`

  - `"ce-claude-code-managed-settings-2026-10-06"`

  - `"ce-connectors-2026-09-16"`

  - `"ce-project-tags-2026-10-09"`

  - `"efs-2026-10-01"`

  - `"google-managed-data-controls-2026-09-01"`

  - `"mcp-client-2026-11-21"`

  - `"platform-efs-attestation-2026-11-05"`

  - `"resumption-2026-10-08"`

  - `"thinking-display-titles-2026-12-01"`

  - `"user-profiles-billing-2026-10-01"`

### Body parameters

- `name: string`

  The name of the memory store, 1 to 255 characters long, without control characters. Names don't have to be unique. Shown to the agent in sessions that attach the store.

  minLength: 1, maxLength: 255

- `backend: optional BetaManagedAgentsMemoryStoreBackend or null`

  Where the store's memories are kept. Omitting the field or passing null is equivalent to `{"type": "managed"}`. Can't be changed after the store is created.

  - `BetaManagedAgentsManagedMemoryStoreBackend object`

    The service manages the memories. You supply no S3 bucket, and nothing is mounted in the sandbox.

    - `type: "managed"`

- `description: optional string`

  Free-text description of what the store contains, up to 1,024 characters. Shown to the agent in sessions that attach the store, so word it to be useful to the agent.

  maxLength: 1024

- `metadata: optional map[string]`

  Key-value pairs for your own use. At most 16 pairs, keys up to 64 characters, values up to 512 characters.
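
You may want to check the `name` and `metadata` limits before sending a request. The following is a minimal sketch: `valid_store_name` and `valid_metadata_pair` are hypothetical helpers, not part of the API, and they assume the shell counts characters the same way the service does.

```bash
# Hypothetical helper: succeeds only if $1 is 1 to 255 characters with no control characters.
valid_store_name() {
  local name="$1"
  # Assumption: ${#name} matches the service's count (bash counts characters in a UTF-8 locale).
  [ "${#name}" -ge 1 ] && [ "${#name}" -le 255 ] || return 1
  case $name in
    *[[:cntrl:]]*) return 1 ;;  # Reject tabs, newlines, and other control characters.
  esac
  return 0
}

# Hypothetical helper: succeeds only if key $1 and value $2 fit the metadata length limits.
valid_metadata_pair() {
  [ "${#1}" -le 64 ] && [ "${#2}" -le 512 ]
}
```

For example, `valid_store_name "$name" || echo "invalid name" >&2` reports a bad name without a round trip. The service's own validation remains the authority.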

### Returns

- `BetaManagedAgentsBedrockMemoryStore object`

  A `memory_store` on Amazon Bedrock: a named container for agent memories. Attach a store to a session via `resources[]`.

  - `type: "memory_store"`

  - `id: string`

    The unique ID of the memory store (`memstore_...`). Use it to attach the store to a session.

    pattern: ^memstore_(local_)?[0-9A-Za-z]{24}$

  - `archived_at: string or null`

    When the memory store was archived. Null if it hasn't been.

    format: date-time

  - `backend: BetaManagedAgentsMemoryStoreBackend`

    Where the store's memories are kept. It never changes.

    - `BetaManagedAgentsManagedMemoryStoreBackend object`

      The service manages the memories. You supply no S3 bucket, and nothing is mounted in the sandbox.

      - `type: "managed"`

  - `created_at: string`

    When the memory store was created.

    format: date-time

  - `created_by: BetaManagedAgentsCallerIdentity or null`

    The caller that created the memory store. Null when no creator was recorded.

    - `BetaManagedAgentsPersonActor object`

      A person who signed in through an identity provider.

      - `type: "person_actor"`

      - `issuer: string`

        The person's identity provider.

        maxLength: 512

      - `subject: string`

        The person's subject at that identity provider.

        maxLength: 1024

    - `BetaManagedAgentsRoleActor object`

      An IAM role.

      - `type: "role_actor"`

      - `arn: string`

        The IAM role's ARN.

        maxLength: 768

      - `role_id: string`

        The IAM role's unique ID.

        maxLength: 128

    - `BetaManagedAgentsIAMUserActor object`

      An IAM user.

      - `type: "iam_user_actor"`

      - `arn: string`

        The IAM user's ARN at the time of the request. Renaming the user changes its ARN but not its ID.

        maxLength: 768

      - `iam_user_id: string`

        The IAM user's unique ID.

        maxLength: 128

    - `BetaManagedAgentsRootUserActor object`

      The root user of an AWS account.

      - `type: "root_user_actor"`

      - `arn: string`

        The root user's ARN.

        maxLength: 768

  - `description: string`

    Free-text description of what the store contains. Empty string when unset.

  - `metadata: map[string]`

    Key-value pairs for your own use.

  - `name: string`

    Human-readable name for the store.

  - `resource_arn: string or null`

    ARN of the memory store itself, not of an IAM role. It never changes. Null for a store that was created without one.

    maxLength: 512

  - `updated_at: string`

    When the memory store was last changed. Archiving the store also updates this value, but only the first time.

    format: date-time
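
Because `created_by` can take four shapes, a client has to branch on its `type`. The following sketch prints an identifier for the creator. `json_string` and `creator_key` are hypothetical helpers, and the text matching assumes that no metadata key or value reuses these field names and that the values contain no escaped quotes.

```bash
# Hypothetical helper: prints the first string value of key $1 in the JSON text $2.
# Assumption: the value contains no escaped quotes.
json_string() {
  printf '%s\n' "$2" | grep -Eo "\"$1\": *\"[^\"]*\"" | head -n 1 | cut -d '"' -f 4
}

# Hypothetical helper: prints an identifier for the creator of the store in JSON text $1.
creator_key() {
  case $1 in
    *'"person_actor"'*)
      printf '%s %s\n' "$(json_string issuer "$1")" "$(json_string subject "$1")" ;;
    *'"role_actor"'*)      json_string role_id "$1" ;;
    *'"iam_user_actor"'*)  json_string iam_user_id "$1" ;;  # The ID survives a rename.
    *'"root_user_actor"'*) json_string arn "$1" ;;
    *)                     echo "unknown" ;;  # No creator was recorded.
  esac
}
```

The sketch uses `iam_user_id` rather than the ARN because renaming an IAM user changes the ARN. A real JSON parser such as `jq` is likely safer in production scripts.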

### Example

```bash
# Create a store. The x-amz-security-token header is needed only for temporary credentials.
curl "https://bedrock.$AWS_REGION.amazonaws.com/anthropic/v1/memory_stores" \
    -H 'Content-Type: application/json' \
    -H 'anthropic-version: 2026-10-21' \
    -H 'anthropic-beta: managed-agents-2026-04-01' \
    --aws-sigv4 "aws:amz:$AWS_REGION:bedrock" \
    --user "$AWS_ACCESS_KEY_ID:$AWS_SECRET_ACCESS_KEY" \
    -H "x-amz-security-token: $AWS_SESSION_TOKEN" \
    -d '{
          "name": "User Preferences",
          "description": "Per-user preferences and project context."
        }'
```

#### Response (200)

```json
{
  "id": "memstore_01Wf3kQ8tZxB2mVr7HcJ4aNd",
  "archived_at": null,
  "backend": {
    "type": "managed"
  },
  "created_at": "2026-03-15T10:00:00Z",
  "created_by": {
    "arn": "arn:aws:iam::111122223333:role/ExampleRole",
    "role_id": "AROAEXAMPLEID",
    "type": "role_actor"
  },
  "description": "Per-user preferences and project context.",
  "metadata": {},
  "name": "User Preferences",
  "resource_arn": null,
  "type": "memory_store",
  "updated_at": "2026-03-15T10:00:00Z"
}
```
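
The retrieve, update, delete, and archive endpoints on this page take the new store's ID, so it can help to capture it at creation time. This sketch also sets `backend` and `metadata` explicitly. The function name `create_store` and the `team` metadata pair are hypothetical.

```bash
# Hypothetical helper: creates a store and prints only its ID (nothing on failure).
# The "team" metadata pair is an illustrative assumption.
create_store() {
  curl --silent --show-error --fail \
      "https://bedrock.$AWS_REGION.amazonaws.com/anthropic/v1/memory_stores" \
      -H 'Content-Type: application/json' \
      -H 'anthropic-version: 2026-10-21' \
      -H 'anthropic-beta: managed-agents-2026-04-01' \
      --aws-sigv4 "aws:amz:$AWS_REGION:bedrock" \
      --user "$AWS_ACCESS_KEY_ID:$AWS_SECRET_ACCESS_KEY" \
      -H "x-amz-security-token: $AWS_SESSION_TOKEN" \
      -d '{
            "name": "User Preferences",
            "backend": {"type": "managed"},
            "metadata": {"team": "support"}
          }' |
    # Match the documented ID pattern, then keep the quoted value.
    grep -Eo '"id": *"memstore_(local_)?[0-9A-Za-z]{24}"' |
    cut -d '"' -f 4
}
```

Run `MEMORY_STORE_ID=$(create_store)` and check that the variable isn't empty before using it.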

## List Memory Stores

**GET** `/anthropic/v1/memory_stores`

Lists memory stores, newest first, one page at a time.

### Query parameters

- `"created_at[gte]": optional string`

  Return only memory stores created at or after this time.

  format: date-time

- `"created_at[lte]": optional string`

  Return only memory stores created at or before this time.

  format: date-time

- `created_by_me: optional boolean`

  When true, return only memory stores that the caller created. Defaults to false.

- `include_archived: optional boolean`

  Include archived stores in results. Defaults to false.

- `limit: optional number`

  Maximum number of stores to return per page. Defaults to 20; the maximum is 100.

  format: int32, maximum: 100

- `page: optional string`

  Opaque pagination cursor from a previous response. It doesn't carry filters: resend them with every request.
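
The `created_at` parameter names contain square brackets, which need care in a URL. One way to send them is sketched here, assuming the service accepts the percent-encoded forms `%5B` and `%5D`. The function name `list_stores_between` is hypothetical.

```bash
# Hypothetical helper: lists stores created from time $1 to time $2, including archived ones.
list_stores_between() {
  # --get moves the data into the query string.
  # --data-urlencode encodes only the value, so the brackets in the names are pre-encoded
  # (assumption: the service decodes %5B and %5D back to [ and ]).
  curl --silent --show-error --fail --get \
      "https://bedrock.$AWS_REGION.amazonaws.com/anthropic/v1/memory_stores" \
      --data-urlencode "created_at%5Bgte%5D=$1" \
      --data-urlencode "created_at%5Blte%5D=$2" \
      --data-urlencode "include_archived=true" \
      -H 'anthropic-version: 2026-10-21' \
      -H 'anthropic-beta: managed-agents-2026-04-01' \
      --aws-sigv4 "aws:amz:$AWS_REGION:bedrock" \
      --user "$AWS_ACCESS_KEY_ID:$AWS_SECRET_ACCESS_KEY" \
      -H "x-amz-security-token: $AWS_SESSION_TOKEN"
}
```

For example, `list_stores_between 2026-03-01T00:00:00Z 2026-03-31T23:59:59Z` requests the first page of stores created in March 2026. The parameters appear in alphabetical order because AWS Signature Version 4 signs a sorted query string.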

### Headers

- `"anthropic-version": optional string`

  The version of the Claude API you want to use.

  Read more about [versioning and our version history](https://platform.claude.com/docs/en/api/versioning?sdk=http).

- `"anthropic-beta": optional array of AnthropicBeta`

  This endpoint is in beta: requests must send `managed-agents-2026-04-01` in this header.

  - `string`

  - `"computer-use-2024-10-22"`

  - `"computer-use-2025-01-24"`

  - `"output-128k-2025-02-19"`

  - `"mcp-client-2025-04-04"`

  - `"mcp-client-2025-11-20"`

  - `"dev-full-thinking-2025-05-14"`

  - `"interleaved-thinking-2025-05-14"`

  - `"code-execution-2025-05-22"`

  - `"context-1m-2025-08-07"`

  - `"context-management-2025-06-27"`

  - `"model-context-window-exceeded-2025-08-26"`

  - `"fast-mode-2026-02-01"`

  - `"output-300k-2026-03-24"`

  - `"user-profiles-2026-03-24"`

  - `"user-profiles-2026-08-18"`

  - `"user-profiles-2026-09-04"`

  - `"advisor-tool-2026-03-01"`

  - `"managed-agents-2026-04-01"`

  - `"dreaming-2026-04-21"`

  - `"thinking-token-count-2026-05-13"`

  - `"server-side-fallback-2026-06-01"`

  - `"server-side-fallback-2026-07-01"`

  - `"fallback-credit-2026-06-01"`

  - `"fallback-credit-2026-07-01"`

  - `"agent-memory-2026-07-22"`

  - `"mid-conversation-tool-changes-2026-07-01"`

  - `"compact-2026-01-12"`

  - `"computer-use-2025-11-24"`

  - `"mcp-tunnels-2026-06-22"`

  - `"structured-outputs-2025-11-13"`

  - `"task-budgets-2026-03-13"`

  - `"thinking-display-updates-2026-08-18"`

  - `"mid-conversation-output-config-2026-07-01"`

  - `"thinking-binding-controls-2026-08-01"`

  - `"mid-conversation-system-clear-at-2026-08-21"`

  - `"compact-2026-09-04"`

  - `"inline-tools-2026-09-15"`

  - `"mcp-client-2026-09-15"`

  - `"ce-plugins-2026-09-01"`

  - `"spend-limit-reads-2026-09-26"`

  - `"telemetry-destinations-2026-08-11"`

  - `"webhooks-2026-10-07"`

  - `"admin-user-sign-out-2026-10-08"`

  - `"message-threads-2026-08-12"`

  - `"analytics-usage-cost-2026-08-24"`

  - `"experimental-claude-tag-2026-10-21"`

  - `"admin-ip-allowlist-2026-10-22"`

  - `"ce-claude-code-managed-settings-2026-10-06"`

  - `"ce-connectors-2026-09-16"`

  - `"ce-project-tags-2026-10-09"`

  - `"efs-2026-10-01"`

  - `"google-managed-data-controls-2026-09-01"`

  - `"mcp-client-2026-11-21"`

  - `"platform-efs-attestation-2026-11-05"`

  - `"resumption-2026-10-08"`

  - `"thinking-display-titles-2026-12-01"`

  - `"user-profiles-billing-2026-10-01"`

### Returns

- `data: array of BetaManagedAgentsBedrockMemoryStoreListItem`

  Memory stores on this page, newest first.

  - `type: "memory_store"`

  - `id: string`

    The unique ID of the memory store (`memstore_...`). Use it to attach the store to a session.

    pattern: ^memstore_(local_)?[0-9A-Za-z]{24}$

  - `archived_at: string or null`

    When the memory store was archived. Null if it hasn't been.

    format: date-time

  - `created_at: string`

    When the memory store was created.

    format: date-time

  - `created_by_me: boolean`

    True when the caller that made this list request created the memory store. Otherwise false.

  - `name: string`

    Human-readable name for the store.

  - `resource_arn: string or null`

    ARN of the memory store itself, not of an IAM role. It never changes. Null for a store that was created without one.

    maxLength: 512

  - `updated_at: string`

    When the memory store was last changed. Archiving the store also updates this value, but only the first time.

    format: date-time

- `next_page: string or null`

  Opaque cursor for the next page, or `null` if there are no more results.

  pattern: ^page_[A-Za-z0-9_-]+$

### Example

```bash
# Fetch the first page with the default filters (archived stores excluded).
curl "https://bedrock.$AWS_REGION.amazonaws.com/anthropic/v1/memory_stores" \
    -H 'anthropic-version: 2026-10-21' \
    -H 'anthropic-beta: managed-agents-2026-04-01' \
    --aws-sigv4 "aws:amz:$AWS_REGION:bedrock" \
    --user "$AWS_ACCESS_KEY_ID:$AWS_SECRET_ACCESS_KEY" \
    -H "x-amz-security-token: $AWS_SESSION_TOKEN"
```

#### Response (200)

```json
{
  "data": [
    {
      "id": "memstore_01Wf3kQ8tZxB2mVr7HcJ4aNd",
      "archived_at": null,
      "created_at": "2026-03-15T10:00:00Z",
      "created_by_me": true,
      "name": "User Preferences",
      "resource_arn": null,
      "type": "memory_store",
      "updated_at": "2026-03-15T10:00:00Z"
    }
  ],
  "next_page": "page_N"
}
```
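
To read every page, pass each `next_page` value back as `page` until it is `null`, and resend the filters each time because the cursor doesn't carry them. A minimal sketch of that loop follows. The function name `list_my_store_ids` is hypothetical, and the text matching stands in for a JSON parser.

```bash
# Hypothetical helper: prints the ID of every non-archived store the caller created, one per line.
list_my_store_ids() {
  local page="" body
  while :; do
    # Filters go out on every request; "page" is added only once a cursor exists.
    body=$(curl --silent --show-error --fail --get \
        "https://bedrock.$AWS_REGION.amazonaws.com/anthropic/v1/memory_stores" \
        --data "created_by_me=true" \
        --data "limit=100" \
        ${page:+--data "page=$page"} \
        -H 'anthropic-version: 2026-10-21' \
        -H 'anthropic-beta: managed-agents-2026-04-01' \
        --aws-sigv4 "aws:amz:$AWS_REGION:bedrock" \
        --user "$AWS_ACCESS_KEY_ID:$AWS_SECRET_ACCESS_KEY" \
        -H "x-amz-security-token: $AWS_SESSION_TOKEN") || return 1

    # Print the store IDs on this page.
    printf '%s\n' "$body" | grep -Eo '"id": *"memstore_[0-9A-Za-z_]+"' | cut -d '"' -f 4

    # A null next_page doesn't match, which leaves page empty and ends the loop.
    page=$(printf '%s\n' "$body" |
      sed -n 's/.*"next_page": *"\(page_[A-Za-z0-9_-]*\)".*/\1/p')
    [ -n "$page" ] || break
  done
}
```

The cursor pattern allows only letters, digits, underscores, and hyphens, so it needs no URL encoding.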

## Retrieve a Memory Store

**GET** `/anthropic/v1/memory_stores/{memory_store_id}`

Retrieves a memory store by its ID.

### Path parameters

- `memory_store_id: string`

  The ID of the memory store to retrieve (`memstore_...`).

### Headers

- `"anthropic-version": optional string`

  The version of the Claude API you want to use.

  Read more about [versioning and our version history](https://platform.claude.com/docs/en/api/versioning?sdk=http).

- `"anthropic-beta": optional array of AnthropicBeta`

  This endpoint is in beta: requests must send `managed-agents-2026-04-01` in this header.

  - `string`

  - `"computer-use-2024-10-22"`

  - `"computer-use-2025-01-24"`

  - `"output-128k-2025-02-19"`

  - `"mcp-client-2025-04-04"`

  - `"mcp-client-2025-11-20"`

  - `"dev-full-thinking-2025-05-14"`

  - `"interleaved-thinking-2025-05-14"`

  - `"code-execution-2025-05-22"`

  - `"context-1m-2025-08-07"`

  - `"context-management-2025-06-27"`

  - `"model-context-window-exceeded-2025-08-26"`

  - `"fast-mode-2026-02-01"`

  - `"output-300k-2026-03-24"`

  - `"user-profiles-2026-03-24"`

  - `"user-profiles-2026-08-18"`

  - `"user-profiles-2026-09-04"`

  - `"advisor-tool-2026-03-01"`

  - `"managed-agents-2026-04-01"`

  - `"dreaming-2026-04-21"`

  - `"thinking-token-count-2026-05-13"`

  - `"server-side-fallback-2026-06-01"`

  - `"server-side-fallback-2026-07-01"`

  - `"fallback-credit-2026-06-01"`

  - `"fallback-credit-2026-07-01"`

  - `"agent-memory-2026-07-22"`

  - `"mid-conversation-tool-changes-2026-07-01"`

  - `"compact-2026-01-12"`

  - `"computer-use-2025-11-24"`

  - `"mcp-tunnels-2026-06-22"`

  - `"structured-outputs-2025-11-13"`

  - `"task-budgets-2026-03-13"`

  - `"thinking-display-updates-2026-08-18"`

  - `"mid-conversation-output-config-2026-07-01"`

  - `"thinking-binding-controls-2026-08-01"`

  - `"mid-conversation-system-clear-at-2026-08-21"`

  - `"compact-2026-09-04"`

  - `"inline-tools-2026-09-15"`

  - `"mcp-client-2026-09-15"`

  - `"ce-plugins-2026-09-01"`

  - `"spend-limit-reads-2026-09-26"`

  - `"telemetry-destinations-2026-08-11"`

  - `"webhooks-2026-10-07"`

  - `"admin-user-sign-out-2026-10-08"`

  - `"message-threads-2026-08-12"`

  - `"analytics-usage-cost-2026-08-24"`

  - `"experimental-claude-tag-2026-10-21"`

  - `"admin-ip-allowlist-2026-10-22"`

  - `"ce-claude-code-managed-settings-2026-10-06"`

  - `"ce-connectors-2026-09-16"`

  - `"ce-project-tags-2026-10-09"`

  - `"efs-2026-10-01"`

  - `"google-managed-data-controls-2026-09-01"`

  - `"mcp-client-2026-11-21"`

  - `"platform-efs-attestation-2026-11-05"`

  - `"resumption-2026-10-08"`

  - `"thinking-display-titles-2026-12-01"`

  - `"user-profiles-billing-2026-10-01"`

### Returns

- `BetaManagedAgentsBedrockMemoryStore object`

  A `memory_store` on Amazon Bedrock: a named container for agent memories. Attach a store to a session via `resources[]`.

  - `type: "memory_store"`

  - `id: string`

    The unique ID of the memory store (`memstore_...`). Use it to attach the store to a session.

    pattern: ^memstore_(local_)?[0-9A-Za-z]{24}$

  - `archived_at: string or null`

    When the memory store was archived. Null if it hasn't been.

    format: date-time

  - `backend: BetaManagedAgentsMemoryStoreBackend`

    Where the store's memories are kept. It never changes.

    - `BetaManagedAgentsManagedMemoryStoreBackend object`

      The service manages the memories. You supply no S3 bucket, and nothing is mounted in the sandbox.

      - `type: "managed"`

  - `created_at: string`

    When the memory store was created.

    format: date-time

  - `created_by: BetaManagedAgentsCallerIdentity or null`

    The caller that created the memory store. Null when no creator was recorded.

    - `BetaManagedAgentsPersonActor object`

      A person who signed in through an identity provider.

      - `type: "person_actor"`

      - `issuer: string`

        The person's identity provider.

        maxLength: 512

      - `subject: string`

        The person's subject at that identity provider.

        maxLength: 1024

    - `BetaManagedAgentsRoleActor object`

      An IAM role.

      - `type: "role_actor"`

      - `arn: string`

        The IAM role's ARN.

        maxLength: 768

      - `role_id: string`

        The IAM role's unique ID.

        maxLength: 128

    - `BetaManagedAgentsIAMUserActor object`

      An IAM user.

      - `type: "iam_user_actor"`

      - `arn: string`

        The IAM user's ARN at the time of the request. Renaming the user changes its ARN but not its ID.

        maxLength: 768

      - `iam_user_id: string`

        The IAM user's unique ID.

        maxLength: 128

    - `BetaManagedAgentsRootUserActor object`

      The root user of an AWS account.

      - `type: "root_user_actor"`

      - `arn: string`

        The root user's ARN.

        maxLength: 768

  - `description: string`

    Free-text description of what the store contains. Empty string when unset.

  - `metadata: map[string]`

    Key-value pairs for your own use.

  - `name: string`

    Human-readable name for the store.

  - `resource_arn: string or null`

    ARN of the memory store itself, not of an IAM role. It never changes. Null for a store that was created without one.

    maxLength: 512

  - `updated_at: string`

    When the memory store was last changed. Archiving the store also updates this value, but only the first time.

    format: date-time

### Example

```bash
# Set MEMORY_STORE_ID to the store's memstore_... ID first.
curl "https://bedrock.$AWS_REGION.amazonaws.com/anthropic/v1/memory_stores/$MEMORY_STORE_ID" \
    -H 'anthropic-version: 2026-10-21' \
    -H 'anthropic-beta: managed-agents-2026-04-01' \
    --aws-sigv4 "aws:amz:$AWS_REGION:bedrock" \
    --user "$AWS_ACCESS_KEY_ID:$AWS_SECRET_ACCESS_KEY" \
    -H "x-amz-security-token: $AWS_SESSION_TOKEN"
```

#### Response (200)

```json
{
  "id": "memstore_01Wf3kQ8tZxB2mVr7HcJ4aNd",
  "archived_at": null,
  "backend": {
    "type": "managed"
  },
  "created_at": "2026-03-15T10:00:00Z",
  "created_by": {
    "arn": "arn:aws:iam::111122223333:role/ExampleRole",
    "role_id": "AROAEXAMPLEID",
    "type": "role_actor"
  },
  "description": "Per-user preferences and project context.",
  "metadata": {},
  "name": "User Preferences",
  "resource_arn": null,
  "type": "memory_store",
  "updated_at": "2026-03-15T10:00:00Z"
}
```
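
The `archived_at` field tells you whether a store can still be updated. This sketch checks the ID against the documented pattern, retrieves the store, and reports its state. The function name `store_status` and its `active` and `archived` labels are hypothetical, and the match assumes no metadata key is named `archived_at`.

```bash
# Hypothetical helper: prints "active" or "archived" for the store with ID $1.
store_status() {
  local body
  # Reject malformed IDs before making a request.
  if ! printf '%s\n' "$1" | grep -Eq '^memstore_(local_)?[0-9A-Za-z]{24}$'; then
    echo "not a memory store ID: $1" >&2
    return 2
  fi

  body=$(curl --silent --show-error --fail \
      "https://bedrock.$AWS_REGION.amazonaws.com/anthropic/v1/memory_stores/$1" \
      -H 'anthropic-version: 2026-10-21' \
      -H 'anthropic-beta: managed-agents-2026-04-01' \
      --aws-sigv4 "aws:amz:$AWS_REGION:bedrock" \
      --user "$AWS_ACCESS_KEY_ID:$AWS_SECRET_ACCESS_KEY" \
      -H "x-amz-security-token: $AWS_SESSION_TOKEN") || return 1

  # archived_at is null until the store is archived.
  if printf '%s\n' "$body" | grep -Eq '"archived_at": *null'; then
    echo "active"
  else
    echo "archived"
  fi
}
```

Calling `store_status "$MEMORY_STORE_ID"` before an update can avoid the HTTP 400 error that archived stores return.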

## Update a Memory Store

**POST** `/anthropic/v1/memory_stores/{memory_store_id}`

Updates a memory store's name, description, or metadata.

### Path parameters

- `memory_store_id: string`

  The ID of the memory store to update (`memstore_...`). The request fails with HTTP status 400 if the store is archived.

### Headers

- `"anthropic-version": optional string`

  The version of the Claude API you want to use.

  Read more about [versioning and our version history](https://platform.claude.com/docs/en/api/versioning?sdk=http).

- `"anthropic-beta": optional array of AnthropicBeta`

  This endpoint is in beta: requests must send `managed-agents-2026-04-01` in this header.

  - `string`

  - `"computer-use-2024-10-22"`

  - `"computer-use-2025-01-24"`

  - `"output-128k-2025-02-19"`

  - `"mcp-client-2025-04-04"`

  - `"mcp-client-2025-11-20"`

  - `"dev-full-thinking-2025-05-14"`

  - `"interleaved-thinking-2025-05-14"`

  - `"code-execution-2025-05-22"`

  - `"context-1m-2025-08-07"`

  - `"context-management-2025-06-27"`

  - `"model-context-window-exceeded-2025-08-26"`

  - `"fast-mode-2026-02-01"`

  - `"output-300k-2026-03-24"`

  - `"user-profiles-2026-03-24"`

  - `"user-profiles-2026-08-18"`

  - `"user-profiles-2026-09-04"`

  - `"advisor-tool-2026-03-01"`

  - `"managed-agents-2026-04-01"`

  - `"dreaming-2026-04-21"`

  - `"thinking-token-count-2026-05-13"`

  - `"server-side-fallback-2026-06-01"`

  - `"server-side-fallback-2026-07-01"`

  - `"fallback-credit-2026-06-01"`

  - `"fallback-credit-2026-07-01"`

  - `"agent-memory-2026-07-22"`

  - `"mid-conversation-tool-changes-2026-07-01"`

  - `"compact-2026-01-12"`

  - `"computer-use-2025-11-24"`

  - `"mcp-tunnels-2026-06-22"`

  - `"structured-outputs-2025-11-13"`

  - `"task-budgets-2026-03-13"`

  - `"thinking-display-updates-2026-08-18"`

  - `"mid-conversation-output-config-2026-07-01"`

  - `"thinking-binding-controls-2026-08-01"`

  - `"mid-conversation-system-clear-at-2026-08-21"`

  - `"compact-2026-09-04"`

  - `"inline-tools-2026-09-15"`

  - `"mcp-client-2026-09-15"`

  - `"ce-plugins-2026-09-01"`

  - `"spend-limit-reads-2026-09-26"`

  - `"telemetry-destinations-2026-08-11"`

  - `"webhooks-2026-10-07"`

  - `"admin-user-sign-out-2026-10-08"`

  - `"message-threads-2026-08-12"`

  - `"analytics-usage-cost-2026-08-24"`

  - `"experimental-claude-tag-2026-10-21"`

  - `"admin-ip-allowlist-2026-10-22"`

  - `"ce-claude-code-managed-settings-2026-10-06"`

  - `"ce-connectors-2026-09-16"`

  - `"ce-project-tags-2026-10-09"`

  - `"efs-2026-10-01"`

  - `"google-managed-data-controls-2026-09-01"`

  - `"mcp-client-2026-11-21"`

  - `"platform-efs-attestation-2026-11-05"`

  - `"resumption-2026-10-08"`

  - `"thinking-display-titles-2026-12-01"`

  - `"user-profiles-billing-2026-10-01"`

### Body parameters

- `description: optional string or null`

  New description for the store, up to 1,024 characters. Pass an empty string to clear it.

  maxLength: 1024

- `metadata: optional map[string] or null`

  Changes to apply to the memory store's metadata. Keys you leave out keep their values.

  Set a key to a string to add or replace it, or to `null` to remove it. After the change, the metadata can hold at most 16 key-value pairs. Keys are 1 to 64 characters long and values at most 512 characters.

- `name: optional string or null`

  The new name of the memory store, 1 to 255 characters long, without control characters.

  Sessions created after the change use the new name for the store's directory under `/mnt/memory/`.

  minLength: 1, maxLength: 255

### Returns

- `BetaManagedAgentsBedrockMemoryStore object`

  A `memory_store` on Amazon Bedrock: a named container for agent memories. Attach a store to a session via `resources[]`.

  - `type: "memory_store"`

  - `id: string`

    The unique ID of the memory store (`memstore_...`). Use it to attach the store to a session.

    pattern: ^memstore_(local_)?[0-9A-Za-z]{24}$

  - `archived_at: string or null`

    When the memory store was archived. Null if it hasn't been.

    format: date-time

  - `backend: BetaManagedAgentsMemoryStoreBackend`

    Where the store's memories are kept. It never changes.

    - `BetaManagedAgentsManagedMemoryStoreBackend object`

      The service manages the memories. You supply no S3 bucket, and nothing is mounted in the sandbox.

      - `type: "managed"`

  - `created_at: string`

    When the memory store was created.

    format: date-time

  - `created_by: BetaManagedAgentsCallerIdentity or null`

    The caller that created the memory store. Null when no creator was recorded.

    - `BetaManagedAgentsPersonActor object`

      A person who signed in through an identity provider.

      - `type: "person_actor"`

      - `issuer: string`

        The person's identity provider.

        maxLength: 512

      - `subject: string`

        The person's subject at that identity provider.

        maxLength: 1024

    - `BetaManagedAgentsRoleActor object`

      An IAM role.

      - `type: "role_actor"`

      - `arn: string`

        The IAM role's ARN.

        maxLength: 768

      - `role_id: string`

        The IAM role's unique ID.

        maxLength: 128

    - `BetaManagedAgentsIAMUserActor object`

      An IAM user.

      - `type: "iam_user_actor"`

      - `arn: string`

        The IAM user's ARN at the time of the request. Renaming the user changes its ARN but not its ID.

        maxLength: 768

      - `iam_user_id: string`

        The IAM user's unique ID.

        maxLength: 128

    - `BetaManagedAgentsRootUserActor object`

      The root user of an AWS account.

      - `type: "root_user_actor"`

      - `arn: string`

        The root user's ARN.

        maxLength: 768

  - `description: string`

    Free-text description of what the store contains. Empty string when unset.

  - `metadata: map[string]`

    Key-value pairs for your own use.

  - `name: string`

    Human-readable name for the store.

  - `resource_arn: string or null`

    ARN of the memory store itself, not of an IAM role. It never changes. Null for a store that was created without one.

    maxLength: 512

  - `updated_at: string`

    When the memory store was last changed. Archiving the store also updates this value, but only the first time.

    format: date-time

### Example

```bash
# The empty body requests no changes; add name, description, or metadata to update them.
curl "https://bedrock.$AWS_REGION.amazonaws.com/anthropic/v1/memory_stores/$MEMORY_STORE_ID" \
    -H 'Content-Type: application/json' \
    -H 'anthropic-version: 2026-10-21' \
    -H 'anthropic-beta: managed-agents-2026-04-01' \
    --aws-sigv4 "aws:amz:$AWS_REGION:bedrock" \
    --user "$AWS_ACCESS_KEY_ID:$AWS_SECRET_ACCESS_KEY" \
    -H "x-amz-security-token: $AWS_SESSION_TOKEN" \
    -d '{}'
```

#### Response (200)

```json
{
  "id": "memstore_01Wf3kQ8tZxB2mVr7HcJ4aNd",
  "archived_at": null,
  "backend": {
    "type": "managed"
  },
  "created_at": "2026-03-15T10:00:00Z",
  "created_by": {
    "arn": "arn:aws:iam::111122223333:role/ExampleRole",
    "role_id": "AROAEXAMPLEID",
    "type": "role_actor"
  },
  "description": "Per-user preferences and project context.",
  "metadata": {},
  "name": "User Preferences",
  "resource_arn": null,
  "type": "memory_store",
  "updated_at": "2026-03-15T10:00:00Z"
}
```
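
A request that changes fields might look like the following sketch, which clears the description, sets one metadata key, and removes another. The function name `update_store` and the `team` and `tier` keys are hypothetical.

```bash
# Hypothetical helper: updates the store with ID $1.
# "description": ""  clears the description.
# "team": "billing"  adds or replaces that key (illustrative name).
# "tier": null       removes that key (illustrative name).
update_store() {
  curl --silent --show-error --fail \
      "https://bedrock.$AWS_REGION.amazonaws.com/anthropic/v1/memory_stores/$1" \
      -H 'Content-Type: application/json' \
      -H 'anthropic-version: 2026-10-21' \
      -H 'anthropic-beta: managed-agents-2026-04-01' \
      --aws-sigv4 "aws:amz:$AWS_REGION:bedrock" \
      --user "$AWS_ACCESS_KEY_ID:$AWS_SECRET_ACCESS_KEY" \
      -H "x-amz-security-token: $AWS_SESSION_TOKEN" \
      -d '{"description": "", "metadata": {"team": "billing", "tier": null}}'
}
```

Run it as `update_store "$MEMORY_STORE_ID"`. Because unlisted keys keep their values, there's no need to retrieve and resend the existing metadata.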

## Delete a Memory Store

**DELETE** `/anthropic/v1/memory_stores/{memory_store_id}`

Permanently deletes a memory store, along with all its memories and versions.

### Path parameters

- `memory_store_id: string`

  The ID of the memory store to delete (`memstore_...`). Deleting a store can't be undone, and no other store can take its ID.

### Headers

- `"anthropic-version": optional string`

  The version of the Claude API you want to use.

  Read more about [versioning and our version history](https://platform.claude.com/docs/en/api/versioning?sdk=http).

- `"anthropic-beta": optional array of AnthropicBeta`

  This endpoint is in beta: requests must send `managed-agents-2026-04-01` in this header.

  - `string`

  - `"computer-use-2024-10-22"`

  - `"computer-use-2025-01-24"`

  - `"output-128k-2025-02-19"`

  - `"mcp-client-2025-04-04"`

  - `"mcp-client-2025-11-20"`

  - `"dev-full-thinking-2025-05-14"`

  - `"interleaved-thinking-2025-05-14"`

  - `"code-execution-2025-05-22"`

  - `"context-1m-2025-08-07"`

  - `"context-management-2025-06-27"`

  - `"model-context-window-exceeded-2025-08-26"`

  - `"fast-mode-2026-02-01"`

  - `"output-300k-2026-03-24"`

  - `"user-profiles-2026-03-24"`

  - `"user-profiles-2026-08-18"`

  - `"user-profiles-2026-09-04"`

  - `"advisor-tool-2026-03-01"`

  - `"managed-agents-2026-04-01"`

  - `"dreaming-2026-04-21"`

  - `"thinking-token-count-2026-05-13"`

  - `"server-side-fallback-2026-06-01"`

  - `"server-side-fallback-2026-07-01"`

  - `"fallback-credit-2026-06-01"`

  - `"fallback-credit-2026-07-01"`

  - `"agent-memory-2026-07-22"`

  - `"mid-conversation-tool-changes-2026-07-01"`

  - `"compact-2026-01-12"`

  - `"computer-use-2025-11-24"`

  - `"mcp-tunnels-2026-06-22"`

  - `"structured-outputs-2025-11-13"`

  - `"task-budgets-2026-03-13"`

  - `"thinking-display-updates-2026-08-18"`

  - `"mid-conversation-output-config-2026-07-01"`

  - `"thinking-binding-controls-2026-08-01"`

  - `"mid-conversation-system-clear-at-2026-08-21"`

  - `"compact-2026-09-04"`

  - `"inline-tools-2026-09-15"`

  - `"mcp-client-2026-09-15"`

  - `"ce-plugins-2026-09-01"`

  - `"spend-limit-reads-2026-09-26"`

  - `"telemetry-destinations-2026-08-11"`

  - `"webhooks-2026-10-07"`

  - `"admin-user-sign-out-2026-10-08"`

  - `"message-threads-2026-08-12"`

  - `"analytics-usage-cost-2026-08-24"`

  - `"experimental-claude-tag-2026-10-21"`

  - `"admin-ip-allowlist-2026-10-22"`

  - `"ce-claude-code-managed-settings-2026-10-06"`

  - `"ce-connectors-2026-09-16"`

  - `"ce-project-tags-2026-10-09"`

  - `"efs-2026-10-01"`

  - `"google-managed-data-controls-2026-09-01"`

  - `"mcp-client-2026-11-21"`

  - `"platform-efs-attestation-2026-11-05"`

  - `"resumption-2026-10-08"`

  - `"thinking-display-titles-2026-12-01"`

  - `"user-profiles-billing-2026-10-01"`

### Returns

- `BetaManagedAgentsDeletedMemoryStore object`

  Confirmation that a `memory_store` was deleted.

  - `type: "memory_store_deleted"`

  - `memory_store_id: string`

    ID of the deleted memory store (a `memstore_...` identifier). The store and all its memories and versions are no longer retrievable.

  - `id: string`

    **Deprecated**: Use `memory_store_id` instead.

    ID of the deleted memory store (a `memstore_...` identifier). The store and all its memories and versions are no longer retrievable.

### Example

```bash
# Deleting a store can't be undone.
curl "https://bedrock.$AWS_REGION.amazonaws.com/anthropic/v1/memory_stores/$MEMORY_STORE_ID" \
    -X DELETE \
    -H 'anthropic-version: 2026-10-21' \
    -H 'anthropic-beta: managed-agents-2026-04-01' \
    --aws-sigv4 "aws:amz:$AWS_REGION:bedrock" \
    --user "$AWS_ACCESS_KEY_ID:$AWS_SECRET_ACCESS_KEY" \
    -H "x-amz-security-token: $AWS_SESSION_TOKEN"
```

#### Response (200)

```json
{
  "id": "id",
  "memory_store_id": "memory_store_id",
  "type": "memory_store_deleted"
}
```
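
Since deletion is permanent, an interactive script may want a confirmation step. This sketch asks you to retype the ID and then reads `memory_store_id` from the response instead of the deprecated `id`. The function name `delete_store` and the prompt are hypothetical.

```bash
# Hypothetical helper: deletes the store with ID $1 after confirmation on stdin.
delete_store() {
  local answer
  printf 'Type %s to confirm deletion: ' "$1" >&2
  read -r answer
  # Stop without sending a request unless the typed ID matches exactly.
  [ "$answer" = "$1" ] || return 1

  curl --silent --show-error --fail -X DELETE \
      "https://bedrock.$AWS_REGION.amazonaws.com/anthropic/v1/memory_stores/$1" \
      -H 'anthropic-version: 2026-10-21' \
      -H 'anthropic-beta: managed-agents-2026-04-01' \
      --aws-sigv4 "aws:amz:$AWS_REGION:bedrock" \
      --user "$AWS_ACCESS_KEY_ID:$AWS_SECRET_ACCESS_KEY" \
      -H "x-amz-security-token: $AWS_SESSION_TOKEN" |
    # Print the ID the service reports as deleted.
    grep -Eo '"memory_store_id": *"[^"]*"' |
    cut -d '"' -f 4
}
```

Run it as `delete_store "$MEMORY_STORE_ID"`. It prints nothing to standard output if you decline or the request fails.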

## Archive a Memory Store

**POST** `/anthropic/v1/memory_stores/{memory_store_id}/archive`

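Archives a memory store. An archived store can't be updated and is left out of list results unless you set `include_archived`.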

### Path parameters

- `memory_store_id: string`

  The ID of the memory store to archive (`memstore_...`). Archiving can't be undone. Archiving a store that is already archived returns it unchanged.
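
Because archiving an archived store returns it unchanged, the request should be safe to retry after a transient failure. The following sketch relies on that behavior. The function name `archive_store` and the retry count are assumptions for illustration.

```bash
# Hypothetical helper: archives the store with ID $1 and prints its archived_at time.
archive_store() {
  # --retry repeats the request on transient errors; the count of 3 is an arbitrary choice.
  curl --silent --show-error --fail --retry 3 -X POST \
      "https://bedrock.$AWS_REGION.amazonaws.com/anthropic/v1/memory_stores/$1/archive" \
      -H 'anthropic-version: 2026-10-21' \
      -H 'anthropic-beta: managed-agents-2026-04-01' \
      --aws-sigv4 "aws:amz:$AWS_REGION:bedrock" \
      --user "$AWS_ACCESS_KEY_ID:$AWS_SECRET_ACCESS_KEY" \
      -H "x-amz-security-token: $AWS_SESSION_TOKEN" |
    grep -Eo '"archived_at": *"[^"]*"' |
    cut -d '"' -f 4
}
```

Running `archive_store "$MEMORY_STORE_ID"` twice should print the same timestamp both times.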

### Headers

- `"anthropic-version": optional string`

  The version of the Claude API you want to use.

  Read more about [versioning and our version history](https://platform.claude.com/docs/en/api/versioning?sdk=http).

- `"anthropic-beta": optional array of AnthropicBeta`

  This endpoint is in beta: requests must send `managed-agents-2026-04-01` in this header.

  - `string`

  - `"computer-use-2024-10-22"`

  - `"computer-use-2025-01-24"`

  - `"output-128k-2025-02-19"`

  - `"mcp-client-2025-04-04"`

  - `"mcp-client-2025-11-20"`

  - `"dev-full-thinking-2025-05-14"`

  - `"interleaved-thinking-2025-05-14"`

  - `"code-execution-2025-05-22"`

  - `"context-1m-2025-08-07"`

  - `"context-management-2025-06-27"`

  - `"model-context-window-exceeded-2025-08-26"`

  - `"fast-mode-2026-02-01"`

  - `"output-300k-2026-03-24"`

  - `"user-profiles-2026-03-24"`

  - `"user-profiles-2026-08-18"`

  - `"user-profiles-2026-09-04"`

  - `"advisor-tool-2026-03-01"`

  - `"managed-agents-2026-04-01"`

  - `"dreaming-2026-04-21"`

  - `"thinking-token-count-2026-05-13"`

  - `"server-side-fallback-2026-06-01"`

  - `"server-side-fallback-2026-07-01"`

  - `"fallback-credit-2026-06-01"`

  - `"fallback-credit-2026-07-01"`

  - `"agent-memory-2026-07-22"`

  - `"mid-conversation-tool-changes-2026-07-01"`

  - `"compact-2026-01-12"`

  - `"computer-use-2025-11-24"`

  - `"mcp-tunnels-2026-06-22"`

  - `"structured-outputs-2025-11-13"`

  - `"task-budgets-2026-03-13"`

  - `"thinking-display-updates-2026-08-18"`

  - `"mid-conversation-output-config-2026-07-01"`

  - `"thinking-binding-controls-2026-08-01"`

  - `"mid-conversation-system-clear-at-2026-08-21"`

  - `"compact-2026-09-04"`

  - `"inline-tools-2026-09-15"`

  - `"mcp-client-2026-09-15"`

  - `"ce-plugins-2026-09-01"`

  - `"spend-limit-reads-2026-09-26"`

  - `"telemetry-destinations-2026-08-11"`

  - `"webhooks-2026-10-07"`

  - `"admin-user-sign-out-2026-10-08"`

  - `"message-threads-2026-08-12"`

  - `"analytics-usage-cost-2026-08-24"`

  - `"experimental-claude-tag-2026-10-21"`

  - `"admin-ip-allowlist-2026-10-22"`

  - `"ce-claude-code-managed-settings-2026-10-06"`

  - `"ce-connectors-2026-09-16"`

  - `"ce-project-tags-2026-10-09"`

  - `"efs-2026-10-01"`

  - `"google-managed-data-controls-2026-09-01"`

  - `"mcp-client-2026-11-21"`

  - `"platform-efs-attestation-2026-11-05"`

  - `"resumption-2026-10-08"`

  - `"thinking-display-titles-2026-12-01"`

  - `"user-profiles-billing-2026-10-01"`

### Returns

- `BetaManagedAgentsBedrockMemoryStore object`

  A `memory_store` on Amazon Bedrock: a named container for agent memories. Attach a store to a session via `resources[]`.

  - `type: "memory_store"`

  - `id: string`

    The unique ID of the memory store (`memstore_...`). Use it to attach the store to a session.

    pattern: ^memstore_(local_)?[0-9A-Za-z]{24}$

  - `archived_at: string or null`

    When the memory store was archived. Null if it hasn't been.

    format: date-time

  - `backend: BetaManagedAgentsMemoryStoreBackend`

    Where the store's memories are kept. Set on create and never changed.

    - `BetaManagedAgentsManagedMemoryStoreBackend object`

      The service manages the memories. You supply no S3 bucket, and nothing is mounted in the sandbox.

      - `type: "managed"`

  - `created_at: string`

    When the memory store was created.

    format: date-time

  - `created_by: BetaManagedAgentsCallerIdentity or null`

    The caller that created the memory store. Null when no creator was recorded.

    - `BetaManagedAgentsPersonActor object`

      A person who signed in through an identity provider.

      - `type: "person_actor"`

      - `issuer: string`

        The person's identity provider.

        maxLength: 512

      - `subject: string`

        The person's subject at that identity provider.

        maxLength: 1024

    - `BetaManagedAgentsRoleActor object`

      An IAM role.

      - `type: "role_actor"`

      - `arn: string`

        The IAM role's ARN.

        maxLength: 768

      - `role_id: string`

        The IAM role's unique ID.

        maxLength: 128

    - `BetaManagedAgentsIAMUserActor object`

      An IAM user.

      - `type: "iam_user_actor"`

      - `arn: string`

        The IAM user's ARN at the time of the request. Renaming the user changes its ARN but not its ID.

        maxLength: 768

      - `iam_user_id: string`

        The IAM user's unique ID.

        maxLength: 128

    - `BetaManagedAgentsRootUserActor object`

      The root user of an AWS account.

      - `type: "root_user_actor"`

      - `arn: string`

        The root user's ARN.

        maxLength: 768

  - `description: string`

    Free-text description of what the store contains. Empty string when unset.

  - `metadata: map[string]`

    Key-value pairs for your own use.

  - `name: string`

    Human-readable name for the store.

  - `resource_arn: string or null`

    ARN of the memory store itself, not of an IAM role. It never changes. Null for a store that was created without one.

    maxLength: 512

  - `updated_at: string`

    When the memory store was last changed. Archiving the store also updates this value, but only the first time the store is archived.

    format: date-time

### Example

```bash
curl https://bedrock.$AWS_REGION.amazonaws.com/anthropic/v1/memory_stores/$MEMORY_STORE_ID/archive \
    -X POST \
    -H 'anthropic-version: 2026-10-21' \
    -H 'anthropic-beta: managed-agents-2026-04-01' \
    --aws-sigv4 "aws:amz:$AWS_REGION:bedrock" \
    --user "$AWS_ACCESS_KEY_ID:$AWS_SECRET_ACCESS_KEY" \
    -H "x-amz-security-token: $AWS_SESSION_TOKEN"
```

#### Response (200)

```json
{
  "id": "memstore_01Wf3kQ8tZxB2mVr7HcJ4aNd",
  "archived_at": null,
  "backend": {
    "type": "managed"
  },
  "created_at": "2026-03-15T10:00:00Z",
  "created_by": {
    "arn": "arn:aws:iam::111122223333:role/ExampleRole",
    "role_id": "AROAEXAMPLEID",
    "type": "role_actor"
  },
  "description": "Per-user preferences and project context.",
  "metadata": {},
  "name": "User Preferences",
  "resource_arn": null,
  "type": "memory_store",
  "updated_at": "2026-03-15T10:00:00Z"
}
```
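
Because archiving can't be undone, a script may want to check its input first and confirm the result afterward. The following is a minimal sketch, assuming the same environment variables as the request example. The function name `archive_store` is hypothetical. It checks the ID against the documented `id` pattern, sends the request, and succeeds only when the response has a non-null `archived_at`.

```bash
# Hypothetical helper: archive a store and confirm that it is archived.
# Exit status: 0 = archived, 1 = request failed or not archived, 2 = malformed ID.
archive_store() {
  local store_id="$1" response

  # Reject anything that does not match the documented memory store ID pattern.
  if ! printf '%s\n' "$store_id" | grep -Eq '^memstore_(local_)?[0-9A-Za-z]{24}$'; then
    echo "not a memory store ID: $store_id" >&2
    return 2
  fi

  response=$(curl --silent --show-error --fail -X POST \
    "https://bedrock.$AWS_REGION.amazonaws.com/anthropic/v1/memory_stores/$store_id/archive" \
    -H 'anthropic-version: 2026-10-21' \
    -H 'anthropic-beta: managed-agents-2026-04-01' \
    --aws-sigv4 "aws:amz:$AWS_REGION:bedrock" \
    --user "$AWS_ACCESS_KEY_ID:$AWS_SECRET_ACCESS_KEY" \
    -H "x-amz-security-token: $AWS_SESSION_TOKEN") || return 1

  # A quoted value means a timestamp; null has no opening quote.
  # Assumption: no metadata key is also named "archived_at".
  printf '%s\n' "$response" | grep -Eq '"archived_at": *"'
}
```

For example, run `archive_store "$MEMORY_STORE_ID" && echo archived`. Retrying after a network error should be safe, because archiving an already archived store returns it unchanged.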

## Domain types

### Beta Managed Agents Bedrock Memory Store

- `BetaManagedAgentsBedrockMemoryStore object`

  A `memory_store` on Amazon Bedrock: a named container for agent memories. Attach a store to a session via `resources[]`.

  - `type: "memory_store"`

  - `id: string`

    The unique ID of the memory store (`memstore_...`). Use it to attach the store to a session.

    pattern: ^memstore_(local_)?[0-9A-Za-z]{24}$

  - `archived_at: string or null`

    When the memory store was archived. Null if it hasn't been.

    format: date-time

  - `backend: BetaManagedAgentsMemoryStoreBackend`

    Where the store's memories are kept. Set on create and never changed.

    - `BetaManagedAgentsManagedMemoryStoreBackend object`

      The service manages the memories. You supply no S3 bucket, and nothing is mounted in the sandbox.

      - `type: "managed"`

  - `created_at: string`

    When the memory store was created.

    format: date-time

  - `created_by: BetaManagedAgentsCallerIdentity or null`

    The caller that created the memory store. Null when no creator was recorded.

    - `BetaManagedAgentsPersonActor object`

      A person who signed in through an identity provider.

      - `type: "person_actor"`

      - `issuer: string`

        The person's identity provider.

        maxLength: 512

      - `subject: string`

        The person's subject at that identity provider.

        maxLength: 1024

    - `BetaManagedAgentsRoleActor object`

      An IAM role.

      - `type: "role_actor"`

      - `arn: string`

        The IAM role's ARN.

        maxLength: 768

      - `role_id: string`

        The IAM role's unique ID.

        maxLength: 128

    - `BetaManagedAgentsIAMUserActor object`

      An IAM user.

      - `type: "iam_user_actor"`

      - `arn: string`

        The IAM user's ARN at the time of the request. Renaming the user changes its ARN but not its ID.

        maxLength: 768

      - `iam_user_id: string`

        The IAM user's unique ID.

        maxLength: 128

    - `BetaManagedAgentsRootUserActor object`

      The root user of an AWS account.

      - `type: "root_user_actor"`

      - `arn: string`

        The root user's ARN.

        maxLength: 768

  - `description: string`

    Free-text description of what the store contains. Empty string when unset.

  - `metadata: map[string]`

    Key-value pairs for your own use.

  - `name: string`

    Human-readable name for the store.

  - `resource_arn: string or null`

    ARN of the memory store itself, not of an IAM role. It never changes. Null for a store that was created without one.

    maxLength: 512

  - `updated_at: string`

    When the memory store was last changed. Archiving the store also updates this value, but only the first time the store is archived.

    format: date-time

### Beta Managed Agents Bedrock Memory Store List Item

- `BetaManagedAgentsBedrockMemoryStoreListItem object`

  A `memory_store` on Amazon Bedrock, as returned in the list of memory stores. This item contains only the fields listed here. To read the other fields, such as `description`, `metadata`, and `backend`, retrieve the store by its `id`.

  - `type: "memory_store"`

  - `id: string`

    The unique ID of the memory store (`memstore_...`). Use it to attach the store to a session.

    pattern: ^memstore_(local_)?[0-9A-Za-z]{24}$

  - `archived_at: string or null`

    When the memory store was archived. Null if it hasn't been.

    format: date-time

  - `created_at: string`

    When the memory store was created.

    format: date-time

  - `created_by_me: boolean`

    True when the caller that made this list request created the memory store. Otherwise false.

  - `name: string`

    Human-readable name for the store.

  - `resource_arn: string or null`

    ARN of the memory store itself, not of an IAM role. It never changes. Null for a store that was created without one.

    maxLength: 512

  - `updated_at: string`

    When the memory store was last changed. Archiving the store also updates this value, but only the first time the store is archived.

    format: date-time

### Beta Managed Agents Managed Memory Store Backend

- `BetaManagedAgentsManagedMemoryStoreBackend object`

  The service manages the memories. You supply no S3 bucket, and nothing is mounted in the sandbox.

  - `type: "managed"`

### Beta Managed Agents Memory Store Backend

- `BetaManagedAgentsMemoryStoreBackend = BetaManagedAgentsManagedMemoryStoreBackend`

  Where a memory store's memories are kept. Set on create and never changed.

  - `BetaManagedAgentsManagedMemoryStoreBackend object`

    The service manages the memories. You supply no S3 bucket, and nothing is mounted in the sandbox.

    - `type: "managed"`

## Memory Stores › Memories

### Create a Memory

**POST** `/anthropic/v1/memory_stores/{memory_store_id}/memories`

Create a memory at a given path in a memory store.

#### Path parameters

- `memory_store_id: string`

  The ID of the memory store to create the memory in (`memstore_...`).

#### Query parameters

- `view: optional BetaManagedAgentsMemoryView`

  Whether a `memory` or `memory_version` in the response includes its `content`. Defaults to `full` on retrieve operations and to `basic` on list, create, and update operations.

  With `full`, list operations return at most 20 items per page.

  - `"basic"`

    Return the object with `content` set to `null`. The `content_size_bytes` and `content_sha256` fields remain populated, so sync clients can diff without fetching content.

  - `"full"`

    Return the object with `content` populated. On list endpoints, `view=full` caps `limit` at 20.

#### Headers

- `"anthropic-version": optional string`

  The version of the Claude API you want to use.

  Read more about versioning and our version history [here](https://platform.claude.com/docs/en/api/versioning?sdk=http).

- `"anthropic-beta": optional array of AnthropicBeta`

  This endpoint is in beta: requests must send `managed-agents-2026-04-01` in this header.

  - `string`

  - `"computer-use-2024-10-22"`

  - `"computer-use-2025-01-24"`

  - `"output-128k-2025-02-19"`

  - `"mcp-client-2025-04-04"`

  - `"mcp-client-2025-11-20"`

  - `"dev-full-thinking-2025-05-14"`

  - `"interleaved-thinking-2025-05-14"`

  - `"code-execution-2025-05-22"`

  - `"context-1m-2025-08-07"`

  - `"context-management-2025-06-27"`

  - `"model-context-window-exceeded-2025-08-26"`

  - `"fast-mode-2026-02-01"`

  - `"output-300k-2026-03-24"`

  - `"user-profiles-2026-03-24"`

  - `"user-profiles-2026-08-18"`

  - `"user-profiles-2026-09-04"`

  - `"advisor-tool-2026-03-01"`

  - `"managed-agents-2026-04-01"`

  - `"dreaming-2026-04-21"`

  - `"thinking-token-count-2026-05-13"`

  - `"server-side-fallback-2026-06-01"`

  - `"server-side-fallback-2026-07-01"`

  - `"fallback-credit-2026-06-01"`

  - `"fallback-credit-2026-07-01"`

  - `"agent-memory-2026-07-22"`

  - `"mid-conversation-tool-changes-2026-07-01"`

  - `"compact-2026-01-12"`

  - `"computer-use-2025-11-24"`

  - `"mcp-tunnels-2026-06-22"`

  - `"structured-outputs-2025-11-13"`

  - `"task-budgets-2026-03-13"`

  - `"thinking-display-updates-2026-08-18"`

  - `"mid-conversation-output-config-2026-07-01"`

  - `"thinking-binding-controls-2026-08-01"`

  - `"mid-conversation-system-clear-at-2026-08-21"`

  - `"compact-2026-09-04"`

  - `"inline-tools-2026-09-15"`

  - `"mcp-client-2026-09-15"`

  - `"ce-plugins-2026-09-01"`

  - `"spend-limit-reads-2026-09-26"`

  - `"telemetry-destinations-2026-08-11"`

  - `"webhooks-2026-10-07"`

  - `"admin-user-sign-out-2026-10-08"`

  - `"message-threads-2026-08-12"`

  - `"analytics-usage-cost-2026-08-24"`

  - `"experimental-claude-tag-2026-10-21"`

  - `"admin-ip-allowlist-2026-10-22"`

  - `"ce-claude-code-managed-settings-2026-10-06"`

  - `"ce-connectors-2026-09-16"`

  - `"ce-project-tags-2026-10-09"`

  - `"efs-2026-10-01"`

  - `"google-managed-data-controls-2026-09-01"`

  - `"mcp-client-2026-11-21"`

  - `"platform-efs-attestation-2026-11-05"`

  - `"resumption-2026-10-08"`

  - `"thinking-display-titles-2026-12-01"`

  - `"user-profiles-billing-2026-10-01"`

#### Body parameters

- `content: string or null`

  The UTF-8 text content of the new memory. Pass `""` to create an empty memory.

  The maximum size is 100 kB (102,400 bytes).

- `path: string`

  The path of the new memory, such as `/projects/foo/notes.md`. Paths are case-sensitive.

  A path starts with `/` and has 1 to 20 segments. A segment can't be empty and can't be `.` or `..`. A path can't contain control characters, format characters, or the line and paragraph separators U+2028 and U+2029. It must be in Unicode Normalization Form C and at most 1,024 bytes long.

  minLength: 2, maxLength: 1024, pattern: ^(/[^/ ]+)+$
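
Most of these limits can be checked locally before you send a request. The following is a minimal sketch; `check_memory_path` and `check_memory_file` are hypothetical names. It applies the byte limits, the pattern as printed, the segment count, and the `.` and `..` rule. It doesn't check Normalization Form C, format characters, or U+2028 and U+2029, so the server can still reject a path that passes.

```bash
# Hypothetical helper: succeed if the path passes a subset of the documented rules.
check_memory_path() {
  local path="$1"

  # At most 1,024 bytes (wc -c counts bytes, not characters).
  [ "$(printf '%s' "$path" | wc -c)" -le 1024 ] || return 1

  # No control characters. This also stops a newline from fooling grep below.
  case "$path" in *[[:cntrl:]]*) return 1 ;; esac

  # The documented pattern, limited to 1 to 20 non-empty segments.
  printf '%s\n' "$path" | grep -Eq '^(/[^/ ]+){1,20}$' || return 1

  # No "." or ".." segment. The added slash lets the last segment match too.
  case "$path/" in */./* | */../*) return 1 ;; esac
  return 0
}

# Hypothetical helper: succeed if a file fits the 102,400-byte content limit.
check_memory_file() {
  [ "$(wc -c < "$1")" -le 102400 ]
}

check_memory_path /projects/foo/notes.md && echo valid   # valid
check_memory_path /projects/../notes.md || echo invalid  # invalid
```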

#### Returns

- `BetaManagedAgentsMemory object`

  A text document at a path inside a memory store.

  `content` is `null` when the response uses `view=basic`. `content_size_bytes` and `content_sha256` are always set, so you can detect changes without fetching the content. To retrieve, update, or delete a memory, pass its ID, which stays the same when its path changes.

  See the [memory guide](https://platform.claude.com/docs/en/managed-agents/memory?sdk=http#view-and-edit-memories) to learn more about working with memories.

  - `type: "memory"`

  - `id: string`

    The unique ID of the memory (`mem_...`). It stays the same when the memory's path changes.

    To retrieve, update, or delete the memory, pass this ID.

  - `content_sha256: string`

    Lowercase hex SHA-256 digest of the UTF-8 `content` bytes (64 characters). The server applies no normalization, so clients can compute the same hash locally, either to check for staleness or to pass as a `content_sha256` precondition on update. Always populated, regardless of `view`.

  - `content_size_bytes: number`

    The size of the memory's `content` in UTF-8 bytes. It is set regardless of `view`.

    format: int32

  - `created_at: string`

    When this memory was created, in RFC 3339 format.

    format: date-time

  - `memory_store_id: string`

    ID of the memory store this memory belongs to (a `memstore_...` value).

  - `memory_version_id: string`

    The ID of the memory version that holds the memory's current content (`memver_...`).

    Memory versions don't have a flag that marks the latest one. To find the latest version, compare version IDs with this field.

    See the [memory guide](https://platform.claude.com/docs/en/managed-agents/memory?sdk=http#audit-memory-changes) to learn more about memory versions.

  - `path: string`

    Hierarchical path of the memory within the store, e.g. `/projects/foo/notes.md`. Always starts with `/`. Paths are case-sensitive and unique within a store. Maximum 1,024 bytes.

  - `updated_at: string`

    When the memory was last changed, in RFC 3339 format.

    To find out who made the change, look at `created_by` on the memory version that `memory_version_id` references.

    format: date-time

  - `content: optional string or null`

    The memory's UTF-8 text content, or `null` when the response uses `view=basic`.

    The maximum size is 100 kB (102,400 bytes).
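
Since the server hashes the UTF-8 bytes without normalization, you can reproduce `content_sha256` and `content_size_bytes` locally. The following is a minimal sketch, assuming GNU `sha256sum` is available (on macOS, `shasum -a 256` is an alternative) and the input is UTF-8. The two function names are hypothetical and mirror the field names.

```bash
# Hypothetical helper: lowercase hex SHA-256 of the exact bytes given.
# printf '%s' adds no trailing newline, which would change the digest.
content_sha256() {
  printf '%s' "$1" | sha256sum | cut -d' ' -f1
}

# Hypothetical helper: size in bytes, not characters.
content_size_bytes() {
  printf '%s' "$1" | wc -c | tr -d ' '
}

content_sha256 'abc'      # ba7816bf8f01cfea414140de5dae2223b00361a396177a9cb410ff61f20015ad
content_size_bytes 'abc'  # 3
```

Size is counted in bytes, so a non-ASCII character such as U+00E9 adds two bytes in UTF-8 rather than one.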

#### Example

```bash
curl https://bedrock.$AWS_REGION.amazonaws.com/anthropic/v1/memory_stores/$MEMORY_STORE_ID/memories \
    -H 'Content-Type: application/json' \
    -H 'anthropic-version: 2026-10-21' \
    -H 'anthropic-beta: managed-agents-2026-04-01' \
    --aws-sigv4 "aws:amz:$AWS_REGION:bedrock" \
    --user "$AWS_ACCESS_KEY_ID:$AWS_SECRET_ACCESS_KEY" \
    -H "x-amz-security-token: $AWS_SESSION_TOKEN" \
    -d '{
          "content": "content",
          "path": "/P"
        }'
```

##### Response (200)

```json
{
  "id": "id",
  "content_sha256": "content_sha256",
  "content_size_bytes": 0,
  "created_at": "2019-12-27T18:11:19.117Z",
  "memory_store_id": "memory_store_id",
  "memory_version_id": "memory_version_id",
  "path": "path",
  "type": "memory",
  "updated_at": "2019-12-27T18:11:19.117Z",
  "content": "content"
}
```
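
Create operations default to `view=basic`, so the response omits the content unless you ask for it. The following is a minimal sketch of a request that passes `view=full`, assuming the same environment variables as the request example. The function name `create_memory_full` is hypothetical, and the caller is assumed to supply a valid JSON body.

```bash
# Hypothetical helper: create a memory and ask for its content in the response.
# $1 = memory store ID, $2 = JSON body with "path" and "content".
create_memory_full() {
  local store_id="$1" body="$2"

  # The URL is quoted so the shell does not treat "?" as a glob character.
  curl --silent --show-error --fail \
    "https://bedrock.$AWS_REGION.amazonaws.com/anthropic/v1/memory_stores/$store_id/memories?view=full" \
    -H 'Content-Type: application/json' \
    -H 'anthropic-version: 2026-10-21' \
    -H 'anthropic-beta: managed-agents-2026-04-01' \
    --aws-sigv4 "aws:amz:$AWS_REGION:bedrock" \
    --user "$AWS_ACCESS_KEY_ID:$AWS_SECRET_ACCESS_KEY" \
    -H "x-amz-security-token: $AWS_SESSION_TOKEN" \
    -d "$body"
}
```

For example, `create_memory_full "$MEMORY_STORE_ID" '{"path": "/notes/todo.md", "content": ""}'` creates an empty memory.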

### List Memories

**GET** `/anthropic/v1/memory_stores/{memory_store_id}/memories`

List the memories in a memory store, one page at a time.

#### Path parameters

- `memory_store_id: string`

  The ID of the memory store to list memories from (`memstore_...`).

#### Query parameters

- `depth: optional number`

  How far below `path_prefix` to list. Defaults to `0`, which lists every memory below the prefix.

  Pass `1` to list only the direct children. Deeper memories are then grouped into `memory_prefix` items.

  format: int32, maximum: 1

- `limit: optional number`

  The maximum number of items to return per page, from 1 to 100. Defaults to 20.

  With `view=full`, a page holds at most 20 items. `memory` and `memory_prefix` items both count toward the limit.

  format: int32

- `page: optional string`

  The `next_page` value from a previous response, to get the next page. Omit it to get the first page.

- `path_prefix: optional string`

  Return only memories whose path starts with this prefix, such as `/notes/`. This value appears in request URLs. Do not include secrets or personally identifiable information.

  Omit it to list the whole store. The prefix must end with `/` and matches whole segments, so `/notes/` matches `/notes/todo.md` but not `/notes-archive/todo.md`.

- `view: optional BetaManagedAgentsMemoryView`

  Whether each memory in the response includes `content`. Defaults to `basic`, which sets it to `null`.

  With `full`, a page holds at most 20 items.

  - `"basic"`

    Return the object with `content` set to `null`. The `content_size_bytes` and `content_sha256` fields remain populated, so sync clients can diff without fetching content.

  - `"full"`

    Return the object with `content` populated. On list endpoints, `view=full` caps `limit` at 20.
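
The way `path_prefix` and `depth=1` combine can be modeled locally. The following is a minimal sketch of the rules described here, not the server's implementation; `list_depth1` and the sample paths are hypothetical. It prints items in input order, while the API uses its own server-defined order.

```bash
# Hypothetical model of depth=1: reads paths on stdin, $1 is a prefix ending in "/".
list_depth1() {
  awk -v prefix="$1" '
    index($0, prefix) == 1 {                    # keep paths that start with the prefix
      rest = substr($0, length(prefix) + 1)
      slash = index(rest, "/")
      if (slash == 0) {
        print "memory", $0                      # direct child
      } else {
        dir = prefix substr(rest, 1, slash)     # first directory below the prefix
        if (!seen[dir]++) print "memory_prefix", dir
      }
    }'
}

printf '%s\n' /notes/todo.md /notes/2026/jan.md /notes/2026/feb.md /notes-archive/todo.md |
  list_depth1 /notes/
# memory /notes/todo.md
# memory_prefix /notes/2026/
```

The trailing `/` on the prefix is what excludes `/notes-archive/todo.md`, and both memories under `/notes/2026/` collapse into one marker.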

#### Headers

- `"anthropic-version": optional string`

  The version of the Claude API you want to use.

  Read more about versioning and our version history [here](https://platform.claude.com/docs/en/api/versioning?sdk=http).

- `"anthropic-beta": optional array of AnthropicBeta`

  This endpoint is in beta: requests must send `managed-agents-2026-04-01` in this header.

  - `string`

  - `"computer-use-2024-10-22"`

  - `"computer-use-2025-01-24"`

  - `"output-128k-2025-02-19"`

  - `"mcp-client-2025-04-04"`

  - `"mcp-client-2025-11-20"`

  - `"dev-full-thinking-2025-05-14"`

  - `"interleaved-thinking-2025-05-14"`

  - `"code-execution-2025-05-22"`

  - `"context-1m-2025-08-07"`

  - `"context-management-2025-06-27"`

  - `"model-context-window-exceeded-2025-08-26"`

  - `"fast-mode-2026-02-01"`

  - `"output-300k-2026-03-24"`

  - `"user-profiles-2026-03-24"`

  - `"user-profiles-2026-08-18"`

  - `"user-profiles-2026-09-04"`

  - `"advisor-tool-2026-03-01"`

  - `"managed-agents-2026-04-01"`

  - `"dreaming-2026-04-21"`

  - `"thinking-token-count-2026-05-13"`

  - `"server-side-fallback-2026-06-01"`

  - `"server-side-fallback-2026-07-01"`

  - `"fallback-credit-2026-06-01"`

  - `"fallback-credit-2026-07-01"`

  - `"agent-memory-2026-07-22"`

  - `"mid-conversation-tool-changes-2026-07-01"`

  - `"compact-2026-01-12"`

  - `"computer-use-2025-11-24"`

  - `"mcp-tunnels-2026-06-22"`

  - `"structured-outputs-2025-11-13"`

  - `"task-budgets-2026-03-13"`

  - `"thinking-display-updates-2026-08-18"`

  - `"mid-conversation-output-config-2026-07-01"`

  - `"thinking-binding-controls-2026-08-01"`

  - `"mid-conversation-system-clear-at-2026-08-21"`

  - `"compact-2026-09-04"`

  - `"inline-tools-2026-09-15"`

  - `"mcp-client-2026-09-15"`

  - `"ce-plugins-2026-09-01"`

  - `"spend-limit-reads-2026-09-26"`

  - `"telemetry-destinations-2026-08-11"`

  - `"webhooks-2026-10-07"`

  - `"admin-user-sign-out-2026-10-08"`

  - `"message-threads-2026-08-12"`

  - `"analytics-usage-cost-2026-08-24"`

  - `"experimental-claude-tag-2026-10-21"`

  - `"admin-ip-allowlist-2026-10-22"`

  - `"ce-claude-code-managed-settings-2026-10-06"`

  - `"ce-connectors-2026-09-16"`

  - `"ce-project-tags-2026-10-09"`

  - `"efs-2026-10-01"`

  - `"google-managed-data-controls-2026-09-01"`

  - `"mcp-client-2026-11-21"`

  - `"platform-efs-attestation-2026-11-05"`

  - `"resumption-2026-10-08"`

  - `"thinking-display-titles-2026-12-01"`

  - `"user-profiles-billing-2026-10-01"`

#### Returns

- `data: optional array of BetaManagedAgentsMemoryListItem`

  One page of results. Each item is either a `memory` object or, when `depth` is `1`, a `memory_prefix` rollup marker. Items are returned in a stable, server-defined order.

  - `BetaManagedAgentsMemory object`

    A text document at a path inside a memory store.

    `content` is `null` when the response uses `view=basic`. `content_size_bytes` and `content_sha256` are always set, so you can detect changes without fetching the content. To retrieve, update, or delete a memory, pass its ID, which stays the same when its path changes.

    See the [memory guide](https://platform.claude.com/docs/en/managed-agents/memory?sdk=http#view-and-edit-memories) to learn more about working with memories.

    - `type: "memory"`

    - `id: string`

      The unique ID of the memory (`mem_...`). It stays the same when the memory's path changes.

      To retrieve, update, or delete the memory, pass this ID.

    - `content_sha256: string`

      Lowercase hex SHA-256 digest of the UTF-8 `content` bytes (64 characters). The server applies no normalization, so clients can compute the same hash locally, either to check for staleness or to pass as a `content_sha256` precondition on update. Always populated, regardless of `view`.

    - `content_size_bytes: number`

      The size of the memory's `content` in UTF-8 bytes. It is set regardless of `view`.

      format: int32

    - `created_at: string`

      When this memory was created, in RFC 3339 format.

      format: date-time

    - `memory_store_id: string`

      ID of the memory store this memory belongs to (a `memstore_...` value).

    - `memory_version_id: string`

      The ID of the memory version that holds the memory's current content (`memver_...`).

      Memory versions don't have a flag that marks the latest one. To find the latest version, compare version IDs with this field.

      See the [memory guide](https://platform.claude.com/docs/en/managed-agents/memory?sdk=http#audit-memory-changes) to learn more about memory versions.

    - `path: string`

      Hierarchical path of the memory within the store, e.g. `/projects/foo/notes.md`. Always starts with `/`. Paths are case-sensitive and unique within a store. Maximum 1,024 bytes.

    - `updated_at: string`

      When the memory was last changed, in RFC 3339 format.

      To find out who made the change, look at `created_by` on the memory version that `memory_version_id` references.

      format: date-time

    - `content: optional string or null`

      The memory's UTF-8 text content, or `null` when the response uses `view=basic`.

      The maximum size is 100 kB (102,400 bytes).

  - `BetaManagedAgentsMemoryPrefix object`

    A directory marker that [List Memories](https://platform.claude.com/docs/en/api/beta/memory_stores/memories/list?sdk=http) returns instead of the memories below the requested `depth`.

    It stands for one or more memories whose paths start with `path`. It isn't a stored object and doesn't have an ID. Each marker counts toward the page `limit`.

    - `type: "memory_prefix"`

    - `path: string`

      The rolled-up path prefix, including a trailing `/` (e.g. `/projects/foo/`). Pass this value as `path_prefix` on a subsequent list call to drill into the directory.

- `next_page: optional string or null`

  The value to pass as `page` to get the next page, or `null` if there are no more results.

#### Example

```bash
curl https://bedrock.$AWS_REGION.amazonaws.com/anthropic/v1/memory_stores/$MEMORY_STORE_ID/memories \
    -H 'anthropic-version: 2026-10-21' \
    -H 'anthropic-beta: managed-agents-2026-04-01' \
    --aws-sigv4 "aws:amz:$AWS_REGION:bedrock" \
    --user "$AWS_ACCESS_KEY_ID:$AWS_SECRET_ACCESS_KEY" \
    -H "x-amz-security-token: $AWS_SESSION_TOKEN"
```

##### Response (200)

```json
{
  "data": [
    {
      "id": "mem_011CZkZ9X2dpNyB6YbtxvB6e",
      "content_sha256": "ba7936d94c84d948a2232088f78228f175df6a8353b2d5bc9228eee5794a0024",
      "content_size_bytes": 28,
      "created_at": "2026-03-15T10:00:00Z",
      "memory_store_id": "memstore_01Wf3kQ8tZxB2mVr7HcJ4aNd",
      "memory_version_id": "memver_011CZkZBJq5dWxk9fVLNcPht",
      "path": "/preferences/formatting.md",
      "type": "memory",
      "updated_at": "2026-03-15T10:00:00Z",
      "content": null
    }
  ],
  "next_page": "page_MjAyNS0wNS0xNFQwMDowMDowMFo="
}
```
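
To read every page, pass each `next_page` value back as `page` until it is `null`. The following is a minimal sketch, assuming the same environment variables as the request example. The function name `list_all_pages` is hypothetical, and `sed` stands in for a real JSON parser.

```bash
# Hypothetical helper: print the raw JSON of every page.
# $1 = memory store ID, $2 = optional path prefix ending in "/".
list_all_pages() {
  local store_id="$1" prefix="${2:-}" page="" body

  while :; do
    # -G sends the encoded values as a query string.
    # ${var:+...} adds a parameter only when the variable is non-empty.
    body=$(curl --silent --show-error --fail -G \
      "https://bedrock.$AWS_REGION.amazonaws.com/anthropic/v1/memory_stores/$store_id/memories" \
      --data-urlencode 'limit=100' \
      ${page:+--data-urlencode "page=$page"} \
      ${prefix:+--data-urlencode "path_prefix=$prefix"} \
      -H 'anthropic-version: 2026-10-21' \
      -H 'anthropic-beta: managed-agents-2026-04-01' \
      --aws-sigv4 "aws:amz:$AWS_REGION:bedrock" \
      --user "$AWS_ACCESS_KEY_ID:$AWS_SECRET_ACCESS_KEY" \
      -H "x-amz-security-token: $AWS_SESSION_TOKEN") || return 1
    printf '%s\n' "$body"

    # Empty when next_page is null or absent, which ends the loop.
    page=$(printf '%s\n' "$body" | sed -n 's/.*"next_page": *"\([^"]*\)".*/\1/p')
    [ -n "$page" ] || break
  done
}
```

For example, run `list_all_pages "$MEMORY_STORE_ID" /notes/`. The sketch keeps the default `basic` view so that a page can hold up to 100 items instead of 20.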

### Retrieve a Memory

**GET** `/anthropic/v1/memory_stores/{memory_store_id}/memories/{memory_id}`

Retrieve a single memory by its ID.

#### Path parameters

- `memory_store_id: string`

  The ID of the memory store that holds the memory (`memstore_...`).

- `memory_id: string`

  The ID of the memory to retrieve (`mem_...`).

#### Query parameters

- `view: optional BetaManagedAgentsMemoryView`

  Whether a `memory` or `memory_version` in the response includes its `content`. Defaults to `full` on retrieve operations and to `basic` on list, create, and update operations.

  With `full`, list operations return at most 20 items per page.

  - `"basic"`

    Return the object with `content` set to `null`. The `content_size_bytes` and `content_sha256` fields remain populated, so sync clients can diff without fetching content.

  - `"full"`

    Return the object with `content` populated. On list endpoints, `view=full` caps `limit` at 20.

#### Headers

- `"anthropic-version": optional string`

  The version of the Claude API you want to use.

  Read more about versioning and our version history [here](https://platform.claude.com/docs/en/api/versioning?sdk=http).

- `"anthropic-beta": optional array of AnthropicBeta`

  This endpoint is in beta: requests must send `managed-agents-2026-04-01` in this header.

  - `string`

  - `"computer-use-2024-10-22"`

  - `"computer-use-2025-01-24"`

  - `"output-128k-2025-02-19"`

  - `"mcp-client-2025-04-04"`

  - `"mcp-client-2025-11-20"`

  - `"dev-full-thinking-2025-05-14"`

  - `"interleaved-thinking-2025-05-14"`

  - `"code-execution-2025-05-22"`

  - `"context-1m-2025-08-07"`

  - `"context-management-2025-06-27"`

  - `"model-context-window-exceeded-2025-08-26"`

  - `"fast-mode-2026-02-01"`

  - `"output-300k-2026-03-24"`

  - `"user-profiles-2026-03-24"`

  - `"user-profiles-2026-08-18"`

  - `"user-profiles-2026-09-04"`

  - `"advisor-tool-2026-03-01"`

  - `"managed-agents-2026-04-01"`

  - `"dreaming-2026-04-21"`

  - `"thinking-token-count-2026-05-13"`

  - `"server-side-fallback-2026-06-01"`

  - `"server-side-fallback-2026-07-01"`

  - `"fallback-credit-2026-06-01"`

  - `"fallback-credit-2026-07-01"`

  - `"agent-memory-2026-07-22"`

  - `"mid-conversation-tool-changes-2026-07-01"`

  - `"compact-2026-01-12"`

  - `"computer-use-2025-11-24"`

  - `"mcp-tunnels-2026-06-22"`

  - `"structured-outputs-2025-11-13"`

  - `"task-budgets-2026-03-13"`

  - `"thinking-display-updates-2026-08-18"`

  - `"mid-conversation-output-config-2026-07-01"`

  - `"thinking-binding-controls-2026-08-01"`

  - `"mid-conversation-system-clear-at-2026-08-21"`

  - `"compact-2026-09-04"`

  - `"inline-tools-2026-09-15"`

  - `"mcp-client-2026-09-15"`

  - `"ce-plugins-2026-09-01"`

  - `"spend-limit-reads-2026-09-26"`

  - `"telemetry-destinations-2026-08-11"`

  - `"webhooks-2026-10-07"`

  - `"admin-user-sign-out-2026-10-08"`

  - `"message-threads-2026-08-12"`

  - `"analytics-usage-cost-2026-08-24"`

  - `"experimental-claude-tag-2026-10-21"`

  - `"admin-ip-allowlist-2026-10-22"`

  - `"ce-claude-code-managed-settings-2026-10-06"`

  - `"ce-connectors-2026-09-16"`

  - `"ce-project-tags-2026-10-09"`

  - `"efs-2026-10-01"`

  - `"google-managed-data-controls-2026-09-01"`

  - `"mcp-client-2026-11-21"`

  - `"platform-efs-attestation-2026-11-05"`

  - `"resumption-2026-10-08"`

  - `"thinking-display-titles-2026-12-01"`

  - `"user-profiles-billing-2026-10-01"`

#### Returns

- `BetaManagedAgentsMemory object`

  A text document at a path inside a memory store.

  `content` is `null` when the response uses `view=basic`. `content_size_bytes` and `content_sha256` are always set, so you can detect changes without fetching the content. To retrieve, update, or delete a memory, pass its ID, which stays the same when its path changes.

  See the [memory guide](https://platform.claude.com/docs/en/managed-agents/memory?sdk=http#view-and-edit-memories) to learn more about working with memories.

  - `type: "memory"`

  - `id: string`

    The unique ID of the memory (`mem_...`). It stays the same when the memory's path changes.

    To retrieve, update, or delete the memory, pass this ID.

  - `content_sha256: string`

    Lowercase hex SHA-256 digest of the UTF-8 `content` bytes (64 characters). The server applies no normalization, so clients can compute the same hash locally, either to check for staleness or to pass as a `content_sha256` precondition on update. Always populated, regardless of `view`.

  - `content_size_bytes: number`

    The size of the memory's `content` in UTF-8 bytes. It is set regardless of `view`.

    format: int32

  - `created_at: string`

    When this memory was created, in RFC 3339 format.

    format: date-time

  - `memory_store_id: string`

    ID of the memory store this memory belongs to (a `memstore_...` value).

  - `memory_version_id: string`

    The ID of the memory version that holds the memory's current content (`memver_...`).

    Memory versions don't have a flag that marks the latest one. To find the latest version, compare version IDs with this field.

    See the [memory guide](https://platform.claude.com/docs/en/managed-agents/memory?sdk=http#audit-memory-changes) to learn more about memory versions.

  - `path: string`

    Hierarchical path of the memory within the store, e.g. `/projects/foo/notes.md`. Always starts with `/`. Paths are case-sensitive and unique within a store. Maximum 1,024 bytes.

  - `updated_at: string`

    When the memory was last changed, in RFC 3339 format.

    To find out who made the change, look at `created_by` on the memory version that `memory_version_id` references.

    format: date-time

  - `content: optional string or null`

    The memory's UTF-8 text content, or `null` when the response uses `view=basic`.

    The maximum size is 100 kB (102,400 bytes).
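
A version is the latest one when its ID equals the memory's `memory_version_id`. The following is a minimal sketch of that comparison; `is_current_version` and the sample IDs are hypothetical, and `sed` stands in for a real JSON parser.

```bash
# Hypothetical helper: reads a memory object on stdin.
# Succeeds if $1 (a memver_... ID) is the version that holds the current content.
is_current_version() {
  local current
  current=$(sed -n 's/.*"memory_version_id": *"\([^"]*\)".*/\1/p')
  [ -n "$current" ] && [ "$current" = "$1" ]
}

# Hypothetical, shortened memory object.
memory='{"type": "memory", "memory_version_id": "memver_example2"}'
printf '%s\n' "$memory" | is_current_version memver_example2 && echo current  # current
printf '%s\n' "$memory" | is_current_version memver_example1 || echo older    # older
```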

#### Example

```bash
curl https://bedrock.$AWS_REGION.amazonaws.com/anthropic/v1/memory_stores/$MEMORY_STORE_ID/memories/$MEMORY_ID \
    -H 'anthropic-version: 2026-10-21' \
    -H 'anthropic-beta: managed-agents-2026-04-01' \
    --aws-sigv4 "aws:amz:$AWS_REGION:bedrock" \
    --user "$AWS_ACCESS_KEY_ID:$AWS_SECRET_ACCESS_KEY" \
    -H "x-amz-security-token: $AWS_SESSION_TOKEN"
```

##### Response (200)

```json
{
  "id": "id",
  "content_sha256": "content_sha256",
  "content_size_bytes": 0,
  "created_at": "2019-12-27T18:11:19.117Z",
  "memory_store_id": "memory_store_id",
  "memory_version_id": "memory_version_id",
  "path": "path",
  "type": "memory",
  "updated_at": "2019-12-27T18:11:19.117Z",
  "content": "content"
}
```
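
A sync client can retrieve a memory with `view=basic` and compare hashes instead of downloading the content. The following is a minimal sketch, assuming the same environment variables as the request example, GNU `sha256sum`, and a local file that holds the content as UTF-8. The function name `memory_matches_file` is hypothetical, and `sed` stands in for a real JSON parser.

```bash
# Hypothetical helper: compare a stored memory with a local file by hash.
# Exit status: 0 = same content, 1 = different content, 2 = could not compare.
memory_matches_file() {
  local store_id="$1" memory_id="$2" file="$3" body remote_hash local_hash

  [ -r "$file" ] || return 2

  # view=basic returns content as null but still includes content_sha256.
  body=$(curl --silent --show-error --fail \
    "https://bedrock.$AWS_REGION.amazonaws.com/anthropic/v1/memory_stores/$store_id/memories/$memory_id?view=basic" \
    -H 'anthropic-version: 2026-10-21' \
    -H 'anthropic-beta: managed-agents-2026-04-01' \
    --aws-sigv4 "aws:amz:$AWS_REGION:bedrock" \
    --user "$AWS_ACCESS_KEY_ID:$AWS_SECRET_ACCESS_KEY" \
    -H "x-amz-security-token: $AWS_SESSION_TOKEN") || return 2

  # Extract the 64-character hex digest from the response.
  remote_hash=$(printf '%s\n' "$body" |
    sed -n 's/.*"content_sha256": *"\([0-9a-f]\{64\}\)".*/\1/p')
  [ -n "$remote_hash" ] || return 2

  local_hash=$(sha256sum < "$file" | cut -d' ' -f1)
  [ "$remote_hash" = "$local_hash" ]
}
```

For example, run `memory_matches_file "$MEMORY_STORE_ID" "$MEMORY_ID" notes.md && echo "up to date"`. The comparison is byte for byte, so a trailing newline or a different line ending counts as a change.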

### Update a Memory

**POST** `/anthropic/v1/memory_stores/{memory_store_id}/memories/{memory_id}`

Update a memory's `content`, its `path`, or both.

#### Path parameters

- `memory_store_id: string`

  The ID of the memory store that holds the memory (`memstore_...`).

- `memory_id: string`

  The ID of the memory to update (`mem_...`).

#### Query parameters

- `view: optional BetaManagedAgentsMemoryView`

  Whether a `memory` or `memory_version` in the response includes its `content`. Defaults to `full` on retrieve operations and to `basic` on list, create, and update operations.

  With `full`, list operations return at most 20 items per page.

  - `"basic"`

    Return the object with `content` set to `null`. The `content_size_bytes` and `content_sha256` fields remain populated, so sync clients can diff without fetching content.

  - `"full"`

    Return the object with `content` populated. On list endpoints, `view=full` caps `limit` at 20.

#### Headers

- `"anthropic-version": optional string`

  The version of the Claude API you want to use.

  Read more about versioning and our version history [here](https://platform.claude.com/docs/en/api/versioning?sdk=http).

- `"anthropic-beta": optional array of AnthropicBeta`

  This endpoint is in beta: requests must send `managed-agents-2026-04-01` in this header.

  - `string`

  - `"computer-use-2024-10-22"`

  - `"computer-use-2025-01-24"`

  - `"output-128k-2025-02-19"`

  - `"mcp-client-2025-04-04"`

  - `"mcp-client-2025-11-20"`

  - `"dev-full-thinking-2025-05-14"`

  - `"interleaved-thinking-2025-05-14"`

  - `"code-execution-2025-05-22"`

  - `"context-1m-2025-08-07"`

  - `"context-management-2025-06-27"`

  - `"model-context-window-exceeded-2025-08-26"`

  - `"fast-mode-2026-02-01"`

  - `"output-300k-2026-03-24"`

  - `"user-profiles-2026-03-24"`

  - `"user-profiles-2026-08-18"`

  - `"user-profiles-2026-09-04"`

  - `"advisor-tool-2026-03-01"`

  - `"managed-agents-2026-04-01"`

  - `"dreaming-2026-04-21"`

  - `"thinking-token-count-2026-05-13"`

  - `"server-side-fallback-2026-06-01"`

  - `"server-side-fallback-2026-07-01"`

  - `"fallback-credit-2026-06-01"`

  - `"fallback-credit-2026-07-01"`

  - `"agent-memory-2026-07-22"`

  - `"mid-conversation-tool-changes-2026-07-01"`

  - `"compact-2026-01-12"`

  - `"computer-use-2025-11-24"`

  - `"mcp-tunnels-2026-06-22"`

  - `"structured-outputs-2025-11-13"`

  - `"task-budgets-2026-03-13"`

  - `"thinking-display-updates-2026-08-18"`

  - `"mid-conversation-output-config-2026-07-01"`

  - `"thinking-binding-controls-2026-08-01"`

  - `"mid-conversation-system-clear-at-2026-08-21"`

  - `"compact-2026-09-04"`

  - `"inline-tools-2026-09-15"`

  - `"mcp-client-2026-09-15"`

  - `"ce-plugins-2026-09-01"`

  - `"spend-limit-reads-2026-09-26"`

  - `"telemetry-destinations-2026-08-11"`

  - `"webhooks-2026-10-07"`

  - `"admin-user-sign-out-2026-10-08"`

  - `"message-threads-2026-08-12"`

  - `"analytics-usage-cost-2026-08-24"`

  - `"experimental-claude-tag-2026-10-21"`

  - `"admin-ip-allowlist-2026-10-22"`

  - `"ce-claude-code-managed-settings-2026-10-06"`

  - `"ce-connectors-2026-09-16"`

  - `"ce-project-tags-2026-10-09"`

  - `"efs-2026-10-01"`

  - `"google-managed-data-controls-2026-09-01"`

  - `"mcp-client-2026-11-21"`

  - `"platform-efs-attestation-2026-11-05"`

  - `"resumption-2026-10-08"`

  - `"thinking-display-titles-2026-12-01"`

  - `"user-profiles-billing-2026-10-01"`

#### Body parameters

- `content: optional string or null`

  New UTF-8 text content for the memory. Maximum 100 kB (102,400 bytes). Omit to leave the content unchanged (e.g., for a rename-only update).

- `path: optional string or null`

  The new path of the memory, which renames it. Omit it to keep the current path.

  The memory keeps its `id`. A path starts with `/` and has 1 to 20 segments. A segment can't be empty and can't be `.` or `..`. A path can't contain control characters, format characters, or the line and paragraph separators U+2028 and U+2029. It must be in Unicode Normalization Form C and at most 1,024 bytes long. Paths are case-sensitive.

  minLength: 2, maxLength: 1024, pattern: ^(/[^/ ]+)+$

- `precondition: optional BetaManagedAgentsPrecondition`

  The condition that the memory must meet for the update to apply. Omit it to update unconditionally.

  If the condition fails, the request fails with HTTP status 409.

  - `type: "content_sha256"`

  - `content_sha256: optional string`

    Expected `content_sha256` of the stored memory (64 lowercase hexadecimal characters). Typically the `content_sha256` returned by a prior read or list call. Because the server applies no content normalization, clients can also compute this locally as the SHA-256 of the UTF-8 content bytes.

    pattern: ^[a-f0-9]{64}$
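
A rename-only update sends `path` and omits `content`. The sketch below checks some of the path rules locally before sending the request. Both function names are hypothetical. The check is partial: it doesn't cover Unicode normalization, format characters, or U+2028 and U+2029, so the server remains the authority on which paths are valid.

```bash
# Hypothetical helper: a partial, client-side check of the path rules.
valid_memory_path() {
  local p="$1" bytes segments
  # Must start with "/".
  case $p in /*) ;; *) return 1 ;; esac
  # Appending "/" lets one set of patterns catch empty, ".", and ".." segments.
  case $p/ in *//* | */./* | */../*) return 1 ;; esac
  # Reject control characters (at least the ASCII ones).
  case $p in *[[:cntrl:]]*) return 1 ;; esac
  bytes=$(printf '%s' "$p" | wc -c)
  # With no empty segments, each "/" starts exactly one segment.
  segments=$(printf '%s' "$p" | tr -cd '/' | wc -c)
  [ "$bytes" -le 1024 ] && [ "$segments" -le 20 ]
}

# Hypothetical helper: rename the memory and leave its content unchanged.
rename_memory() {
  valid_memory_path "$1" || { echo "invalid path: $1" >&2; return 1; }
  local escaped
  # Escape backslashes and double quotes for the JSON string.
  escaped=$(printf '%s' "$1" | sed 's/[\\"]/\\&/g')
  curl -sS "https://bedrock.$AWS_REGION.amazonaws.com/anthropic/v1/memory_stores/$MEMORY_STORE_ID/memories/$MEMORY_ID" \
      -H 'Content-Type: application/json' \
      -H 'anthropic-version: 2026-10-21' \
      -H 'anthropic-beta: managed-agents-2026-04-01' \
      --aws-sigv4 "aws:amz:$AWS_REGION:bedrock" \
      --user "$AWS_ACCESS_KEY_ID:$AWS_SECRET_ACCESS_KEY" \
      -H "x-amz-security-token: $AWS_SESSION_TOKEN" \
      -d "{\"path\": \"$escaped\"}"
}
```

For example, `rename_memory /projects/foo/notes.md`.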

#### Returns

- `BetaManagedAgentsMemory object`

  A text document at a path inside a memory store.

  `content` is `null` when the response uses `view=basic`. `content_size_bytes` and `content_sha256` are always set, so you can detect changes without fetching the content. To retrieve, update, or delete a memory, pass its ID, which stays the same when its path changes.

  See the [memory guide](https://platform.claude.com/docs/en/managed-agents/memory?sdk=http#view-and-edit-memories) to learn more about working with memories.

  - `type: "memory"`

  - `id: string`

    The unique ID of the memory (`mem_...`). It stays the same when the memory's path changes.

    To retrieve, update, or delete the memory, pass this ID.

  - `content_sha256: string`

    Lowercase hex SHA-256 digest of the UTF-8 `content` bytes (64 characters). The server applies no normalization, so clients can compute the same hash locally for staleness checks and as the value for a `content_sha256` precondition on update. Always populated, regardless of `view`.

  - `content_size_bytes: number`

    The size of the memory's `content` in UTF-8 bytes. It is set regardless of `view`.

    format: int32

  - `created_at: string`

    When this memory was created, in RFC 3339 format.

    format: date-time

  - `memory_store_id: string`

    ID of the memory store this memory belongs to (a `memstore_...` value).

  - `memory_version_id: string`

    The ID of the memory version that holds the memory's current content (`memver_...`).

    Memory versions don't have a flag that marks the latest one. To identify the latest version, compare each version's `id` with this field.

    See the [memory guide](https://platform.claude.com/docs/en/managed-agents/memory?sdk=http#audit-memory-changes) to learn more about memory versions.

  - `path: string`

    Hierarchical path of the memory within the store, e.g. `/projects/foo/notes.md`. Always starts with `/`. Paths are case-sensitive and unique within a store. Maximum 1,024 bytes.

  - `updated_at: string`

    When the memory was last changed, in RFC 3339 format.

    To find out who made the change, look at `created_by` on the memory version that `memory_version_id` references.

    format: date-time

  - `content: optional string or null`

    The memory's UTF-8 text content, or `null` when the response uses `view=basic`.

    The maximum size is 100 kB (102,400 bytes).
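
Since the server doesn't normalize content, a local SHA-256 can be compared directly with `content_sha256`. A minimal sketch of that staleness check follows. It assumes GNU `sha256sum` is installed and that a memory response has been saved to a file. Both function names are hypothetical.

```bash
# Hypothetical helper: lowercase hex SHA-256 of a file's exact bytes.
# Assumption: GNU sha256sum is available.
local_sha256() {
  sha256sum < "$1" | cut -d' ' -f1
}

# Hypothetical helper: succeeds when local file $1 differs from the memory
# described by the JSON response saved in file $2.
is_stale() {
  local remote
  remote=$(sed -n 's/.*"content_sha256": *"\([a-f0-9]*\)".*/\1/p' "$2")
  [ "$(local_sha256 "$1")" != "$remote" ]
}
```

The hash covers every byte, so a trailing newline or a change of line endings is enough to make the two values differ.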

#### Example

```bash
curl https://bedrock.$AWS_REGION.amazonaws.com/anthropic/v1/memory_stores/$MEMORY_STORE_ID/memories/$MEMORY_ID \
    -H 'Content-Type: application/json' \
    -H 'anthropic-version: 2026-10-21' \
    -H 'anthropic-beta: managed-agents-2026-04-01' \
    --aws-sigv4 "aws:amz:$AWS_REGION:bedrock" \
    --user "$AWS_ACCESS_KEY_ID:$AWS_SECRET_ACCESS_KEY" \
    -H "x-amz-security-token: $AWS_SESSION_TOKEN" \
    -d '{}'
```
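
The request above sends an empty body. As a sketch of a conditional write, the hypothetical function below sends new `content` with a `content_sha256` precondition and treats HTTP 409 as a failed precondition. It assumes the second argument is already a JSON-encoded string, quotes included.

```bash
# Hypothetical helper: update content only if the stored hash still equals $1.
# Assumption: $2 is a JSON-encoded string such as '"New text\n"'.
update_if_unchanged() {
  local code
  # Discard the body and keep only the HTTP status code.
  code=$(curl -sS -o /dev/null -w '%{http_code}' \
      "https://bedrock.$AWS_REGION.amazonaws.com/anthropic/v1/memory_stores/$MEMORY_STORE_ID/memories/$MEMORY_ID" \
      -H 'Content-Type: application/json' \
      -H 'anthropic-version: 2026-10-21' \
      -H 'anthropic-beta: managed-agents-2026-04-01' \
      --aws-sigv4 "aws:amz:$AWS_REGION:bedrock" \
      --user "$AWS_ACCESS_KEY_ID:$AWS_SECRET_ACCESS_KEY" \
      -H "x-amz-security-token: $AWS_SESSION_TOKEN" \
      -d "{\"content\": $2, \"precondition\": {\"type\": \"content_sha256\", \"content_sha256\": \"$1\"}}")
  case $code in
    200) echo "updated" ;;
    409) echo "precondition failed: re-read the memory and retry" >&2; return 2 ;;
    *) echo "unexpected status: $code" >&2; return 1 ;;
  esac
}
```

Passing the hash from the most recent read keeps the update from overwriting a change made by another writer in the meantime.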

##### Response (200)

```json
{
  "id": "id",
  "content_sha256": "content_sha256",
  "content_size_bytes": 0,
  "created_at": "2019-12-27T18:11:19.117Z",
  "memory_store_id": "memory_store_id",
  "memory_version_id": "memory_version_id",
  "path": "path",
  "type": "memory",
  "updated_at": "2019-12-27T18:11:19.117Z",
  "content": "content"
}
```

### Delete a Memory

**DELETE** `/anthropic/v1/memory_stores/{memory_store_id}/memories/{memory_id}`

Delete a memory. Its versions are not deleted with it.

#### Path parameters

- `memory_store_id: string`

  The ID of the memory store that holds the memory (`memstore_...`).

- `memory_id: string`

  The ID of the memory to delete (`mem_...`).

#### Query parameters

- `expected_content_sha256: optional string`

  Delete the memory only if its current `content_sha256` equals this value, given as 64 lowercase hexadecimal characters. Omit it to delete unconditionally. If the hashes differ, the request fails with HTTP status 409 and nothing is deleted.
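
A conditional delete might look like the following sketch. The function name `delete_if_unchanged` and its exit codes are hypothetical choices for illustration.

```bash
# Hypothetical helper: delete the memory only if its stored hash equals $1.
delete_if_unchanged() {
  local code
  # A hex digest needs no URL encoding.
  code=$(curl -sS -o /dev/null -w '%{http_code}' -X DELETE \
      "https://bedrock.$AWS_REGION.amazonaws.com/anthropic/v1/memory_stores/$MEMORY_STORE_ID/memories/$MEMORY_ID?expected_content_sha256=$1" \
      -H 'anthropic-version: 2026-10-21' \
      -H 'anthropic-beta: managed-agents-2026-04-01' \
      --aws-sigv4 "aws:amz:$AWS_REGION:bedrock" \
      --user "$AWS_ACCESS_KEY_ID:$AWS_SECRET_ACCESS_KEY" \
      -H "x-amz-security-token: $AWS_SESSION_TOKEN")
  case $code in
    200) echo "deleted" ;;
    409) echo "content changed: nothing was deleted" >&2; return 2 ;;
    *) echo "unexpected status: $code" >&2; return 1 ;;
  esac
}
```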

#### Headers

- `"anthropic-version": optional string`

  The version of the Claude API you want to use.

  Read more about versioning and our version history [here](https://platform.claude.com/docs/en/api/versioning?sdk=http).

- `"anthropic-beta": optional array of AnthropicBeta`

  This endpoint is in beta: requests must send `managed-agents-2026-04-01` in this header.

  - `string`

  - `"computer-use-2024-10-22"`

  - `"computer-use-2025-01-24"`

  - `"output-128k-2025-02-19"`

  - `"mcp-client-2025-04-04"`

  - `"mcp-client-2025-11-20"`

  - `"dev-full-thinking-2025-05-14"`

  - `"interleaved-thinking-2025-05-14"`

  - `"code-execution-2025-05-22"`

  - `"context-1m-2025-08-07"`

  - `"context-management-2025-06-27"`

  - `"model-context-window-exceeded-2025-08-26"`

  - `"fast-mode-2026-02-01"`

  - `"output-300k-2026-03-24"`

  - `"user-profiles-2026-03-24"`

  - `"user-profiles-2026-08-18"`

  - `"user-profiles-2026-09-04"`

  - `"advisor-tool-2026-03-01"`

  - `"managed-agents-2026-04-01"`

  - `"dreaming-2026-04-21"`

  - `"thinking-token-count-2026-05-13"`

  - `"server-side-fallback-2026-06-01"`

  - `"server-side-fallback-2026-07-01"`

  - `"fallback-credit-2026-06-01"`

  - `"fallback-credit-2026-07-01"`

  - `"agent-memory-2026-07-22"`

  - `"mid-conversation-tool-changes-2026-07-01"`

  - `"compact-2026-01-12"`

  - `"computer-use-2025-11-24"`

  - `"mcp-tunnels-2026-06-22"`

  - `"structured-outputs-2025-11-13"`

  - `"task-budgets-2026-03-13"`

  - `"thinking-display-updates-2026-08-18"`

  - `"mid-conversation-output-config-2026-07-01"`

  - `"thinking-binding-controls-2026-08-01"`

  - `"mid-conversation-system-clear-at-2026-08-21"`

  - `"compact-2026-09-04"`

  - `"inline-tools-2026-09-15"`

  - `"mcp-client-2026-09-15"`

  - `"ce-plugins-2026-09-01"`

  - `"spend-limit-reads-2026-09-26"`

  - `"telemetry-destinations-2026-08-11"`

  - `"webhooks-2026-10-07"`

  - `"admin-user-sign-out-2026-10-08"`

  - `"message-threads-2026-08-12"`

  - `"analytics-usage-cost-2026-08-24"`

  - `"experimental-claude-tag-2026-10-21"`

  - `"admin-ip-allowlist-2026-10-22"`

  - `"ce-claude-code-managed-settings-2026-10-06"`

  - `"ce-connectors-2026-09-16"`

  - `"ce-project-tags-2026-10-09"`

  - `"efs-2026-10-01"`

  - `"google-managed-data-controls-2026-09-01"`

  - `"mcp-client-2026-11-21"`

  - `"platform-efs-attestation-2026-11-05"`

  - `"resumption-2026-10-08"`

  - `"thinking-display-titles-2026-12-01"`

  - `"user-profiles-billing-2026-10-01"`

#### Returns

- `BetaManagedAgentsDeletedMemory object`

  The confirmation that [Delete a Memory](https://platform.claude.com/docs/en/api/beta/memory_stores/memories/delete?sdk=http) returns.

  Deleting a memory doesn't delete its versions. [List Memory Versions](https://platform.claude.com/docs/en/api/beta/memory_stores/memory_versions/list?sdk=http) returns them while they are retained: each version is kept for at least the version retention period after it was written, unless the store itself is deleted.

  See the [memory guide](https://platform.claude.com/docs/en/managed-agents/memory?sdk=http#audit-memory-changes) to learn more about how long versions are kept.

  - `type: "memory_deleted"`

  - `memory_id: string`

    ID of the deleted memory (a `mem_...` value).

  - `id: string`

    **Deprecated**: Use `memory_id` instead.

    ID of the deleted memory (a `mem_...` value).
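
Because versions outlive the memory, the returned `memory_id` can be used to look up the deleted memory's retained history. A minimal sketch, with the hypothetical function name `list_memory_history`:

```bash
# Hypothetical helper: list the retained versions of memory $1 (mem_...),
# including a memory that has already been deleted.
list_memory_history() {
  # -G sends the --data-urlencode values as a query string on a GET request.
  curl -sS -G "https://bedrock.$AWS_REGION.amazonaws.com/anthropic/v1/memory_stores/$MEMORY_STORE_ID/memory_versions" \
      --data-urlencode "memory_id=$1" \
      -H 'anthropic-version: 2026-10-21' \
      -H 'anthropic-beta: managed-agents-2026-04-01' \
      --aws-sigv4 "aws:amz:$AWS_REGION:bedrock" \
      --user "$AWS_ACCESS_KEY_ID:$AWS_SECRET_ACCESS_KEY" \
      -H "x-amz-security-token: $AWS_SESSION_TOKEN"
}
```

For example, `list_memory_history "$MEMORY_ID"` returns the first page of that history.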

#### Example

```bash
curl https://bedrock.$AWS_REGION.amazonaws.com/anthropic/v1/memory_stores/$MEMORY_STORE_ID/memories/$MEMORY_ID \
    -X DELETE \
    -H 'anthropic-version: 2026-10-21' \
    -H 'anthropic-beta: managed-agents-2026-04-01' \
    --aws-sigv4 "aws:amz:$AWS_REGION:bedrock" \
    --user "$AWS_ACCESS_KEY_ID:$AWS_SECRET_ACCESS_KEY" \
    -H "x-amz-security-token: $AWS_SESSION_TOKEN"
```

##### Response (200)

```json
{
  "id": "id",
  "memory_id": "memory_id",
  "type": "memory_deleted"
}
```

## Memory Stores › Memory Versions

### List Memory Versions

**GET** `/anthropic/v1/memory_stores/{memory_store_id}/memory_versions`

List the memory versions in a memory store, newest first.

#### Path parameters

- `memory_store_id: string`

  The ID of the memory store whose version history you want to list (`memstore_...`).

#### Query parameters

- `"created_at[gte]": optional string`

  Return only versions created at or after this time.

  format: date-time

- `"created_at[lte]": optional string`

  Return only versions created at or before this time.

  format: date-time

- `created_by_me: optional boolean`

  When `true`, return only versions that the caller wrote through the API. Defaults to `false`.

- `limit: optional number`

  The maximum number of versions to return per page, from 1 to 100. Defaults to 20. With `view=full`, a page holds at most 20 versions.

  format: int32

- `memory_id: optional string`

  Return only versions of the memory with this ID (`mem_...`). The filter follows renames and still works after the memory is deleted.

- `operation: optional BetaManagedAgentsMemoryVersionOperation`

  Return only versions that record this kind of change.

  - `"created"`

    The memory was created. This is always the first version in a memory's history.

  - `"modified"`

    The memory's `content`, `path`, or both were changed via update. Writes the agent makes through the filesystem mount also appear as `modified`.

  - `"deleted"`

    The memory was deleted. The `content`, `content_size_bytes`, and `content_sha256` fields are `null` on this version. The preceding version, while it is retained, records the deleted content's size and hash.

- `page: optional string`

  Opaque pagination cursor. Pass the `next_page` value from a previous response.

- `session_id: optional string`

  Return only versions written by an agent in the session with this ID (`sesn_...`).

- `session_thread_id: optional string`

  Return only versions written by the agent of the thread with this ID (`sthr_...`).

- `tool_use_id: optional string`

  Return only the version, if any, appended by the tool call with this `agent.tool_use` event ID (`sevt_...`).

- `view: optional BetaManagedAgentsMemoryView`

  Whether a `memory` or `memory_version` in the response includes its `content`. Defaults to `full` on retrieve operations and to `basic` on list, create, and update operations.

  With `full`, list operations return at most 20 items per page.

  - `"basic"`

    Return the object with `content` set to `null`. The `content_size_bytes` and `content_sha256` fields remain populated, so sync clients can diff without fetching content.

  - `"full"`

    Return the object with `content` populated. On list endpoints, `view=full` caps `limit` at 20.
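
The sketch below passes the time-window filters together with `operation` to list deletions in a period. The function name `list_deletions_between` is hypothetical.

```bash
# Hypothetical helper: list "deleted" versions created between $1 and $2
# (RFC 3339 timestamps, both ends inclusive).
list_deletions_between() {
  # --data-urlencode encodes only the value, so the brackets in the
  # parameter names are written pre-encoded as %5B and %5D.
  curl -sS -G "https://bedrock.$AWS_REGION.amazonaws.com/anthropic/v1/memory_stores/$MEMORY_STORE_ID/memory_versions" \
      --data-urlencode "created_at%5Bgte%5D=$1" \
      --data-urlencode "created_at%5Blte%5D=$2" \
      --data-urlencode 'operation=deleted' \
      -H 'anthropic-version: 2026-10-21' \
      -H 'anthropic-beta: managed-agents-2026-04-01' \
      --aws-sigv4 "aws:amz:$AWS_REGION:bedrock" \
      --user "$AWS_ACCESS_KEY_ID:$AWS_SECRET_ACCESS_KEY" \
      -H "x-amz-security-token: $AWS_SESSION_TOKEN"
}
```

For example, `list_deletions_between 2026-03-01T00:00:00Z 2026-03-31T23:59:59Z`.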

#### Headers

- `"anthropic-version": optional string`

  The version of the Claude API you want to use.

  Read more about versioning and our version history [here](https://platform.claude.com/docs/en/api/versioning?sdk=http).

- `"anthropic-beta": optional array of AnthropicBeta`

  This endpoint is in beta: requests must send `managed-agents-2026-04-01` in this header.

  - `string`

  - `"computer-use-2024-10-22"`

  - `"computer-use-2025-01-24"`

  - `"output-128k-2025-02-19"`

  - `"mcp-client-2025-04-04"`

  - `"mcp-client-2025-11-20"`

  - `"dev-full-thinking-2025-05-14"`

  - `"interleaved-thinking-2025-05-14"`

  - `"code-execution-2025-05-22"`

  - `"context-1m-2025-08-07"`

  - `"context-management-2025-06-27"`

  - `"model-context-window-exceeded-2025-08-26"`

  - `"fast-mode-2026-02-01"`

  - `"output-300k-2026-03-24"`

  - `"user-profiles-2026-03-24"`

  - `"user-profiles-2026-08-18"`

  - `"user-profiles-2026-09-04"`

  - `"advisor-tool-2026-03-01"`

  - `"managed-agents-2026-04-01"`

  - `"dreaming-2026-04-21"`

  - `"thinking-token-count-2026-05-13"`

  - `"server-side-fallback-2026-06-01"`

  - `"server-side-fallback-2026-07-01"`

  - `"fallback-credit-2026-06-01"`

  - `"fallback-credit-2026-07-01"`

  - `"agent-memory-2026-07-22"`

  - `"mid-conversation-tool-changes-2026-07-01"`

  - `"compact-2026-01-12"`

  - `"computer-use-2025-11-24"`

  - `"mcp-tunnels-2026-06-22"`

  - `"structured-outputs-2025-11-13"`

  - `"task-budgets-2026-03-13"`

  - `"thinking-display-updates-2026-08-18"`

  - `"mid-conversation-output-config-2026-07-01"`

  - `"thinking-binding-controls-2026-08-01"`

  - `"mid-conversation-system-clear-at-2026-08-21"`

  - `"compact-2026-09-04"`

  - `"inline-tools-2026-09-15"`

  - `"mcp-client-2026-09-15"`

  - `"ce-plugins-2026-09-01"`

  - `"spend-limit-reads-2026-09-26"`

  - `"telemetry-destinations-2026-08-11"`

  - `"webhooks-2026-10-07"`

  - `"admin-user-sign-out-2026-10-08"`

  - `"message-threads-2026-08-12"`

  - `"analytics-usage-cost-2026-08-24"`

  - `"experimental-claude-tag-2026-10-21"`

  - `"admin-ip-allowlist-2026-10-22"`

  - `"ce-claude-code-managed-settings-2026-10-06"`

  - `"ce-connectors-2026-09-16"`

  - `"ce-project-tags-2026-10-09"`

  - `"efs-2026-10-01"`

  - `"google-managed-data-controls-2026-09-01"`

  - `"mcp-client-2026-11-21"`

  - `"platform-efs-attestation-2026-11-05"`

  - `"resumption-2026-10-08"`

  - `"thinking-display-titles-2026-12-01"`

  - `"user-profiles-billing-2026-10-01"`

#### Returns

- `data: array of BetaManagedAgentsBedrockMemoryVersion`

  Memory versions on this page, newest first.

  - `type: "memory_version"`

  - `id: string`

    Unique identifier for this version (a `memver_...` value).

    pattern: ^memver_(local_)?[0-9A-Za-z]{24}$

  - `content: string or null`

    The memory's UTF-8 text content as of this version. `null` when `view=basic`, when `operation` is `deleted`, or when redacted.

  - `content_sha256: string or null`

    Lowercase hex SHA-256 digest of `content` as of this version (64 characters). `null` when `operation` is `deleted` or when redacted.

  - `content_size_bytes: number or null`

    Size of `content` in bytes as of this version. `null` when `operation` is `deleted` or when redacted.

    format: int32

  - `created_at: string`

    When this version was written.

    format: date-time

  - `created_by: BetaManagedAgentsBedrockMemoryActor`

    Who made this change to the memory. Redacting the version doesn't change this field.

    - `BetaManagedAgentsBedrockSessionActor object`

      A write that an agent made through a memory tool.

      - `type: "session_actor"`

      - `session_id: string`

        ID of the session (`sesn_...`).

      - `session_thread_id: string`

        ID of the thread whose agent made the call (`sthr_...`).

        pattern: ^sthr_(local_)?01[1-9A-HJ-NP-Za-km-z]{22}$

      - `tool_use_id: string`

        The `id` of the call's `agent.tool_use` event (`sevt_...`).

        pattern: ^sevt_(local_)?01[1-9A-HJ-NP-Za-km-z]{22}$

    - `BetaManagedAgentsPersonActor object`

      A person who signed in through an identity provider.

      - `type: "person_actor"`

      - `issuer: string`

        The person's identity provider.

        maxLength: 512

      - `subject: string`

        The person's subject at that identity provider.

        maxLength: 1024

    - `BetaManagedAgentsRoleActor object`

      An IAM role.

      - `type: "role_actor"`

      - `arn: string`

        The IAM role's ARN.

        maxLength: 768

      - `role_id: string`

        The IAM role's unique ID.

        maxLength: 128

    - `BetaManagedAgentsIAMUserActor object`

      An IAM user.

      - `type: "iam_user_actor"`

      - `arn: string`

        The IAM user's ARN at the time of the request. Renaming the user changes its ARN but not its ID.

        maxLength: 768

      - `iam_user_id: string`

        The IAM user's unique ID.

        maxLength: 128

    - `BetaManagedAgentsRootUserActor object`

      The root user of an AWS account.

      - `type: "root_user_actor"`

      - `arn: string`

        The root user's ARN.

        maxLength: 768

  - `memory_id: string`

    The ID of the memory that this version belongs to (`mem_...`). It stays valid as a filter after the memory is deleted.

    pattern: ^mem_(local_)?[0-9A-Za-z]{24}$

  - `memory_store_id: string`

    ID of the memory store this version belongs to (a `memstore_...` value).

    pattern: ^memstore_(local_)?[0-9A-Za-z]{24}$

  - `operation: BetaManagedAgentsMemoryVersionOperation`

    The kind of change this version records: `created`, `modified`, or `deleted`.

    - `"created"`

      The memory was created. This is always the first version in a memory's history.

    - `"modified"`

      The memory's `content`, `path`, or both were changed via update. Writes the agent makes through the filesystem mount also appear as `modified`.

    - `"deleted"`

      The memory was deleted. The `content`, `content_size_bytes`, and `content_sha256` fields are `null` on this version. The preceding version, while it is retained, records the deleted content's size and hash.

  - `path: string or null`

    The memory's path at the time of this write. `null` when redacted.

  - `redacted_at: string or null`

    When the version was redacted, or `null` if it hasn't been.

    format: date-time

  - `redacted_by: BetaManagedAgentsCallerIdentity or null`

    The caller that redacted this version, or `null` if it hasn't been redacted. This is never a session, because no memory tool redacts versions.

    - `BetaManagedAgentsPersonActor object`

      A person who signed in through an identity provider.

    - `BetaManagedAgentsRoleActor object`

      An IAM role.

    - `BetaManagedAgentsIAMUserActor object`

      An IAM user.

    - `BetaManagedAgentsRootUserActor object`

      The root user of an AWS account.

- `next_page: string or null`

  Opaque cursor for the next page, or `null` if there are no more results.

  pattern: ^page_[A-Za-z0-9_-]+$
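
To read every page, pass each `next_page` value back as `page` until it is `null`. The following is a minimal sketch of that loop. The function name `list_all_versions` is hypothetical, and the `sed` expression assumes the cursor matches the pattern above.

```bash
# Hypothetical helper: print every page of versions, one response after another.
list_all_versions() {
  local page='' body
  while :; do
    # The page parameter is added only after the first request.
    # -f makes curl fail on HTTP error statuses, which ends the loop.
    body=$(curl -sS -f -G "https://bedrock.$AWS_REGION.amazonaws.com/anthropic/v1/memory_stores/$MEMORY_STORE_ID/memory_versions" \
        -d 'limit=100' ${page:+-d "page=$page"} \
        -H 'anthropic-version: 2026-10-21' \
        -H 'anthropic-beta: managed-agents-2026-04-01' \
        --aws-sigv4 "aws:amz:$AWS_REGION:bedrock" \
        --user "$AWS_ACCESS_KEY_ID:$AWS_SECRET_ACCESS_KEY" \
        -H "x-amz-security-token: $AWS_SESSION_TOKEN") || return 1
    printf '%s\n' "$body"
    # Assumption: next_page is either null or a page_... string.
    page=$(printf '%s\n' "$body" |
      sed -n 's/.*"next_page": *"\(page_[A-Za-z0-9_-]*\)".*/\1/p')
    [ -n "$page" ] || break
  done
}
```

The sketch keeps the default `view=basic`, since `view=full` would cap each page at 20 versions.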

#### Example

```bash
curl https://bedrock.$AWS_REGION.amazonaws.com/anthropic/v1/memory_stores/$MEMORY_STORE_ID/memory_versions \
    -H 'anthropic-version: 2026-10-21' \
    -H 'anthropic-beta: managed-agents-2026-04-01' \
    --aws-sigv4 "aws:amz:$AWS_REGION:bedrock" \
    --user "$AWS_ACCESS_KEY_ID:$AWS_SECRET_ACCESS_KEY" \
    -H "x-amz-security-token: $AWS_SESSION_TOKEN"
```

##### Response (200)

```json
{
  "data": [
    {
      "id": "memver_011CZkZBJq5dWxk9fVLNcPht",
      "content": null,
      "content_sha256": "ba7936d94c84d948a2232088f78228f175df6a8353b2d5bc9228eee5794a0024",
      "content_size_bytes": 28,
      "created_at": "2026-03-15T10:00:00Z",
      "created_by": {
        "session_id": "sesn_011CZkZAtmR3yMPDzynEDxu7",
        "session_thread_id": "sthr_011CZkZVWa6oJjw1rgXZpnBt",
        "tool_use_id": "sevt_011CZkZHLu7fYzm1hXNPeRjv",
        "type": "session_actor"
      },
      "memory_id": "mem_011CZkZ9X2dpNyB6YbtxvB6e",
      "memory_store_id": "memstore_01Wf3kQ8tZxB2mVr7HcJ4aNd",
      "operation": "created",
      "path": "/preferences/formatting.md",
      "redacted_at": null,
      "redacted_by": null,
      "type": "memory_version"
    }
  ],
  "next_page": "page_N"
}
```

### Retrieve a Memory Version

**GET** `/anthropic/v1/memory_stores/{memory_store_id}/memory_versions/{memory_version_id}`

Retrieve a single memory version by its ID.

#### Path parameters

- `memory_store_id: string`

  The ID of the memory store that holds the version (`memstore_...`).

- `memory_version_id: string`

  The ID of the memory version to retrieve (`memver_...`).

#### Query parameters

- `view: optional BetaManagedAgentsMemoryView`

  Whether a `memory` or `memory_version` in the response includes its `content`. Defaults to `full` on retrieve operations and to `basic` on list, create, and update operations.

  With `full`, list operations return at most 20 items per page.

  - `"basic"`

    Return the object with `content` set to `null`. The `content_size_bytes` and `content_sha256` fields remain populated, so sync clients can diff without fetching content.

  - `"full"`

    Return the object with `content` populated. On list endpoints, `view=full` caps `limit` at 20.

#### Headers

- `"anthropic-version": optional string`

  The version of the Claude API you want to use.

  Read more about versioning and our version history [here](https://platform.claude.com/docs/en/api/versioning?sdk=http).

- `"anthropic-beta": optional array of AnthropicBeta`

  This endpoint is in beta: requests must send `managed-agents-2026-04-01` in this header.

  - `string`

  - `"computer-use-2024-10-22"`

  - `"computer-use-2025-01-24"`

  - `"output-128k-2025-02-19"`

  - `"mcp-client-2025-04-04"`

  - `"mcp-client-2025-11-20"`

  - `"dev-full-thinking-2025-05-14"`

  - `"interleaved-thinking-2025-05-14"`

  - `"code-execution-2025-05-22"`

  - `"context-1m-2025-08-07"`

  - `"context-management-2025-06-27"`

  - `"model-context-window-exceeded-2025-08-26"`

  - `"fast-mode-2026-02-01"`

  - `"output-300k-2026-03-24"`

  - `"user-profiles-2026-03-24"`

  - `"user-profiles-2026-08-18"`

  - `"user-profiles-2026-09-04"`

  - `"advisor-tool-2026-03-01"`

  - `"managed-agents-2026-04-01"`

  - `"dreaming-2026-04-21"`

  - `"thinking-token-count-2026-05-13"`

  - `"server-side-fallback-2026-06-01"`

  - `"server-side-fallback-2026-07-01"`

  - `"fallback-credit-2026-06-01"`

  - `"fallback-credit-2026-07-01"`

  - `"agent-memory-2026-07-22"`

  - `"mid-conversation-tool-changes-2026-07-01"`

  - `"compact-2026-01-12"`

  - `"computer-use-2025-11-24"`

  - `"mcp-tunnels-2026-06-22"`

  - `"structured-outputs-2025-11-13"`

  - `"task-budgets-2026-03-13"`

  - `"thinking-display-updates-2026-08-18"`

  - `"mid-conversation-output-config-2026-07-01"`

  - `"thinking-binding-controls-2026-08-01"`

  - `"mid-conversation-system-clear-at-2026-08-21"`

  - `"compact-2026-09-04"`

  - `"inline-tools-2026-09-15"`

  - `"mcp-client-2026-09-15"`

  - `"ce-plugins-2026-09-01"`

  - `"spend-limit-reads-2026-09-26"`

  - `"telemetry-destinations-2026-08-11"`

  - `"webhooks-2026-10-07"`

  - `"admin-user-sign-out-2026-10-08"`

  - `"message-threads-2026-08-12"`

  - `"analytics-usage-cost-2026-08-24"`

  - `"experimental-claude-tag-2026-10-21"`

  - `"admin-ip-allowlist-2026-10-22"`

  - `"ce-claude-code-managed-settings-2026-10-06"`

  - `"ce-connectors-2026-09-16"`

  - `"ce-project-tags-2026-10-09"`

  - `"efs-2026-10-01"`

  - `"google-managed-data-controls-2026-09-01"`

  - `"mcp-client-2026-11-21"`

  - `"platform-efs-attestation-2026-11-05"`

  - `"resumption-2026-10-08"`

  - `"thinking-display-titles-2026-12-01"`

  - `"user-profiles-billing-2026-10-01"`

#### Returns

- `BetaManagedAgentsBedrockMemoryVersion object`

  One entry in a memory's history on Amazon Bedrock, recording a single change and who made it.

  Every change to a memory adds one version, whether it came through the API or through a memory tool. Retrieving a redacted version succeeds, with `content`, `path`, `content_size_bytes`, and `content_sha256` set to `null`. Check `redacted_at` to find out whether a version was redacted.

  - `type: "memory_version"`

  - `id: string`

    Unique identifier for this version (a `memver_...` value).

    pattern: ^memver_(local_)?[0-9A-Za-z]{24}$

  - `content: string or null`

    The memory's UTF-8 text content as of this version. `null` when `view=basic`, when `operation` is `deleted`, or when redacted.

  - `content_sha256: string or null`

    Lowercase hex SHA-256 digest of `content` as of this version (64 characters). `null` when `operation` is `deleted` or when redacted.

  - `content_size_bytes: number or null`

    Size of `content` in bytes as of this version. `null` when `operation` is `deleted` or when redacted.

    format: int32

  - `created_at: string`

    When this version was written.

    format: date-time

  - `created_by: BetaManagedAgentsBedrockMemoryActor`

    Who made this change to the memory. Redacting the version doesn't change this field.

    - `BetaManagedAgentsBedrockSessionActor object`

      A write that an agent made through a memory tool.

      - `type: "session_actor"`

      - `session_id: string`

        ID of the session (`sesn_...`).

      - `session_thread_id: string`

        ID of the thread whose agent made the call (`sthr_...`).

        pattern: ^sthr_(local_)?01[1-9A-HJ-NP-Za-km-z]{22}$

      - `tool_use_id: string`

        The `id` of the call's `agent.tool_use` event (`sevt_...`).

        pattern: ^sevt_(local_)?01[1-9A-HJ-NP-Za-km-z]{22}$

    - `BetaManagedAgentsPersonActor object`

      A person who signed in through an identity provider.

      - `type: "person_actor"`

      - `issuer: string`

        The person's identity provider.

        maxLength: 512

      - `subject: string`

        The person's subject at that identity provider.

        maxLength: 1024

    - `BetaManagedAgentsRoleActor object`

      An IAM role.

      - `type: "role_actor"`

      - `arn: string`

        The IAM role's ARN.

        maxLength: 768

      - `role_id: string`

        The IAM role's unique ID.

        maxLength: 128

    - `BetaManagedAgentsIAMUserActor object`

      An IAM user.

      - `type: "iam_user_actor"`

      - `arn: string`

        The IAM user's ARN at the time of the request. Renaming the user changes its ARN but not its ID.

        maxLength: 768

      - `iam_user_id: string`

        The IAM user's unique ID.

        maxLength: 128

    - `BetaManagedAgentsRootUserActor object`

      The root user of an AWS account.

      - `type: "root_user_actor"`

      - `arn: string`

        The root user's ARN.

        maxLength: 768

  - `memory_id: string`

    The ID of the memory that this version belongs to (`mem_...`). It stays valid as a filter after the memory is deleted.

    pattern: ^mem_(local_)?[0-9A-Za-z]{24}$

  - `memory_store_id: string`

    ID of the memory store this version belongs to (a `memstore_...` value).

    pattern: ^memstore_(local_)?[0-9A-Za-z]{24}$

  - `operation: BetaManagedAgentsMemoryVersionOperation`

    The kind of change this version records: `created`, `modified`, or `deleted`.

    - `"created"`

      The memory was created. This is always the first version in a memory's history.

    - `"modified"`

      The memory's `content`, `path`, or both were changed via update. Writes the agent makes through the filesystem mount also appear as `modified`.

    - `"deleted"`

      The memory was deleted. The `content`, `content_size_bytes`, and `content_sha256` fields are `null` on this version. The preceding version, while it is retained, records the deleted content's size and hash.

  - `path: string or null`

    The memory's path at the time of this write. `null` when redacted.

  - `redacted_at: string or null`

    When the version was redacted, or `null` if it hasn't been.

    format: date-time

  - `redacted_by: BetaManagedAgentsCallerIdentity or null`

    The caller that redacted this version, or `null` if it hasn't been redacted. This is never a session, because no memory tool redacts versions.

    - `BetaManagedAgentsPersonActor object`

      A person who signed in through an identity provider.

    - `BetaManagedAgentsRoleActor object`

      An IAM role.

    - `BetaManagedAgentsIAMUserActor object`

      An IAM user.

    - `BetaManagedAgentsRootUserActor object`

      The root user of an AWS account.
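
A `null` `content` can come from redaction, from a `deleted` operation, or from `view=basic`, so it doesn't identify the cause on its own. One way to tell the cases apart is sketched below. The function name `version_state` and its output labels are hypothetical, and the input is assumed to be a single memory version object.

```bash
# Hypothetical helper: read one memory version as JSON on stdin and classify it.
# Assumption: the input holds exactly one version object, not a list page.
version_state() {
  local json
  json=$(cat)
  if printf '%s\n' "$json" | grep -q '"redacted_at": *"'; then
    # redacted_at is a timestamp string only after redaction.
    echo "redacted"
  elif printf '%s\n' "$json" | grep -q '"operation": *"deleted"'; then
    echo "deleted"
  else
    # Content exists; it is null only if the request used view=basic.
    echo "intact"
  fi
}
```

`redacted_at` is checked first because a redacted version has `null` content whatever its `operation` is.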

#### Example

```bash
curl https://bedrock.$AWS_REGION.amazonaws.com/anthropic/v1/memory_stores/$MEMORY_STORE_ID/memory_versions/$MEMORY_VERSION_ID \
    -H 'anthropic-version: 2026-10-21' \
    -H 'anthropic-beta: managed-agents-2026-04-01' \
    --aws-sigv4 "aws:amz:$AWS_REGION:bedrock" \
    --user "$AWS_ACCESS_KEY_ID:$AWS_SECRET_ACCESS_KEY" \
    -H "x-amz-security-token: $AWS_SESSION_TOKEN"
```

##### Response (200)

```json
{
  "id": "memver_011CZkZBJq5dWxk9fVLNcPht",
  "content": null,
  "content_sha256": "ba7936d94c84d948a2232088f78228f175df6a8353b2d5bc9228eee5794a0024",
  "content_size_bytes": 28,
  "created_at": "2026-03-15T10:00:00Z",
  "created_by": {
    "session_id": "sesn_011CZkZAtmR3yMPDzynEDxu7",
    "session_thread_id": "sthr_011CZkZVWa6oJjw1rgXZpnBt",
    "tool_use_id": "sevt_011CZkZHLu7fYzm1hXNPeRjv",
    "type": "session_actor"
  },
  "memory_id": "mem_011CZkZ9X2dpNyB6YbtxvB6e",
  "memory_store_id": "memstore_01Wf3kQ8tZxB2mVr7HcJ4aNd",
  "operation": "created",
  "path": "/preferences/formatting.md",
  "redacted_at": null,
  "redacted_by": null,
  "type": "memory_version"
}
```
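
A version's `content_sha256` and `content_size_bytes` can be used to check whether a local copy matches it, even when `content` is `null` in the response. This is a minimal sketch, assuming `sha256sum` is installed and the local file holds the exact UTF-8 bytes. The `verify_content` helper and the `abc` sample are hypothetical and unrelated to the response above.

```bash
# Hypothetical helper, not part of the API.
# Usage: verify_content FILE CONTENT_SHA256 CONTENT_SIZE_BYTES
# Succeeds only if both the digest and the byte count match.
verify_content() {
  actual_sha=$(sha256sum "$1" | cut -d ' ' -f 1)  # lowercase hex digest
  actual_size=$(wc -c < "$1" | tr -d ' ')         # size in bytes, not characters
  [ "$actual_sha" = "$2" ] && [ "$actual_size" -eq "$3" ]
}

# Illustrative input: the three bytes "abc" with no trailing newline.
sample=$(mktemp)
printf 'abc' > "$sample"
verify_content "$sample" \
  ba7816bf8f01cfea414140de5dae2223b00361a396177a9cb410ff61f20015ad 3 \
  && echo "match"  # prints "match"
rm -f "$sample"
```

The helper reads from a file because shell command substitution strips trailing newlines, which would change both the digest and the size.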

### Redact a Memory Version

**POST** `/anthropic/v1/memory_stores/{memory_store_id}/memory_versions/{memory_version_id}/redact`

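Redact a memory version. The version remains retrievable, with `content`, `path`, `content_size_bytes`, and `content_sha256` set to `null`.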

#### Path parameters

- `memory_store_id: string`

  The ID of the memory store that holds the version (`memstore_...`).

- `memory_version_id: string`

  The ID of the memory version to redact (`memver_...`).
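
A script can check both IDs before it builds the request path, which catches swapped or empty variables early. This sketch assumes the path parameters follow the same patterns as the `memory_store_id` and `id` response fields; the `redact_path` helper is hypothetical.

```bash
# Hypothetical helper, not part of the API.
# Usage: redact_path MEMORY_STORE_ID MEMORY_VERSION_ID
# Assumption: path parameters use the patterns documented for the response fields.
redact_path() {
  printf '%s\n' "$1" | LC_ALL=C grep -Eq '^memstore_(local_)?[0-9A-Za-z]{24}$' || return 1
  printf '%s\n' "$2" | LC_ALL=C grep -Eq '^memver_(local_)?[0-9A-Za-z]{24}$' || return 1
  # Both IDs have the expected shape, so print the request path.
  printf '/anthropic/v1/memory_stores/%s/memory_versions/%s/redact\n' "$1" "$2"
}

redact_path memstore_01Wf3kQ8tZxB2mVr7HcJ4aNd memver_011CZkZBJq5dWxk9fVLNcPht
```

A matching pattern only confirms the shape of an ID, not that the store or version exists.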

#### Headers

- `"anthropic-version": optional string`

  The version of the Claude API you want to use.

  Read more about [versioning and the version history](https://platform.claude.com/docs/en/api/versioning?sdk=http).

- `"anthropic-beta": optional array of AnthropicBeta`

  This endpoint is in beta: requests must send `managed-agents-2026-04-01` in this header.

  - `string`

  - `"computer-use-2024-10-22"`

  - `"computer-use-2025-01-24"`

  - `"output-128k-2025-02-19"`

  - `"mcp-client-2025-04-04"`

  - `"mcp-client-2025-11-20"`

  - `"dev-full-thinking-2025-05-14"`

  - `"interleaved-thinking-2025-05-14"`

  - `"code-execution-2025-05-22"`

  - `"context-1m-2025-08-07"`

  - `"context-management-2025-06-27"`

  - `"model-context-window-exceeded-2025-08-26"`

  - `"fast-mode-2026-02-01"`

  - `"output-300k-2026-03-24"`

  - `"user-profiles-2026-03-24"`

  - `"user-profiles-2026-08-18"`

  - `"user-profiles-2026-09-04"`

  - `"advisor-tool-2026-03-01"`

  - `"managed-agents-2026-04-01"`

  - `"dreaming-2026-04-21"`

  - `"thinking-token-count-2026-05-13"`

  - `"server-side-fallback-2026-06-01"`

  - `"server-side-fallback-2026-07-01"`

  - `"fallback-credit-2026-06-01"`

  - `"fallback-credit-2026-07-01"`

  - `"agent-memory-2026-07-22"`

  - `"mid-conversation-tool-changes-2026-07-01"`

  - `"compact-2026-01-12"`

  - `"computer-use-2025-11-24"`

  - `"mcp-tunnels-2026-06-22"`

  - `"structured-outputs-2025-11-13"`

  - `"task-budgets-2026-03-13"`

  - `"thinking-display-updates-2026-08-18"`

  - `"mid-conversation-output-config-2026-07-01"`

  - `"thinking-binding-controls-2026-08-01"`

  - `"mid-conversation-system-clear-at-2026-08-21"`

  - `"compact-2026-09-04"`

  - `"inline-tools-2026-09-15"`

  - `"mcp-client-2026-09-15"`

  - `"ce-plugins-2026-09-01"`

  - `"spend-limit-reads-2026-09-26"`

  - `"telemetry-destinations-2026-08-11"`

  - `"webhooks-2026-10-07"`

  - `"admin-user-sign-out-2026-10-08"`

  - `"message-threads-2026-08-12"`

  - `"analytics-usage-cost-2026-08-24"`

  - `"experimental-claude-tag-2026-10-21"`

  - `"admin-ip-allowlist-2026-10-22"`

  - `"ce-claude-code-managed-settings-2026-10-06"`

  - `"ce-connectors-2026-09-16"`

  - `"ce-project-tags-2026-10-09"`

  - `"efs-2026-10-01"`

  - `"google-managed-data-controls-2026-09-01"`

  - `"mcp-client-2026-11-21"`

  - `"platform-efs-attestation-2026-11-05"`

  - `"resumption-2026-10-08"`

  - `"thinking-display-titles-2026-12-01"`

  - `"user-profiles-billing-2026-10-01"`

#### Returns

- `BetaManagedAgentsBedrockMemoryVersion object`

  One entry in a memory's history on Amazon Bedrock, recording a single change and who made it.

  Every change to a memory adds one version, whether the change came through the API or through a memory tool. Retrieving a redacted version succeeds, with `content`, `path`, `content_size_bytes`, and `content_sha256` set to `null`. Check `redacted_at` to determine whether a version was redacted.

  - `type: "memory_version"`

  - `id: string`

    The unique ID of this version (`memver_...`).

    pattern: ^memver_(local_)?[0-9A-Za-z]{24}$

  - `content: string or null`

    The memory's UTF-8 text content as of this version. `null` when `view=basic`, when `operation` is `deleted`, or when redacted.

  - `content_sha256: string or null`

    Lowercase hex SHA-256 digest of `content` as of this version (64 characters). `null` when `operation` is `deleted` or when redacted.

  - `content_size_bytes: number or null`

    Size of `content` in bytes as of this version. `null` when `operation` is `deleted` or when redacted.

    format: int32

  - `created_at: string`

    When this version was written.

    format: date-time

  - `created_by: BetaManagedAgentsBedrockMemoryActor`

    Who made this change to the memory. Redacting the version doesn't change this field.

    - `BetaManagedAgentsBedrockSessionActor object`

      A write that an agent made through a memory tool.

      - `type: "session_actor"`

      - `session_id: string`

        ID of the session (`sesn_...`).

      - `session_thread_id: string`

        ID of the thread whose agent made the call (`sthr_...`).

        pattern: ^sthr_(local_)?01[1-9A-HJ-NP-Za-km-z]{22}$

      - `tool_use_id: string`

        The `id` of the call's `agent.tool_use` event (`sevt_...`).

        pattern: ^sevt_(local_)?01[1-9A-HJ-NP-Za-km-z]{22}$

    - `BetaManagedAgentsPersonActor object`

      A person who signed in through an identity provider.

      - `type: "person_actor"`

      - `issuer: string`

        The person's identity provider.

        maxLength: 512

      - `subject: string`

        The person's subject identifier at that identity provider.

        maxLength: 1024

    - `BetaManagedAgentsRoleActor object`

      An IAM role.

      - `type: "role_actor"`

      - `arn: string`

        The IAM role's ARN.

        maxLength: 768

      - `role_id: string`

        The IAM role's unique ID.

        maxLength: 128

    - `BetaManagedAgentsIAMUserActor object`

      An IAM user.

      - `type: "iam_user_actor"`

      - `arn: string`

        The IAM user's ARN at the time of the request. Renaming the user changes its ARN but not its ID.

        maxLength: 768

      - `iam_user_id: string`

        The IAM user's unique ID.

        maxLength: 128

    - `BetaManagedAgentsRootUserActor object`

      The root user of an AWS account.

      - `type: "root_user_actor"`

      - `arn: string`

        The root user's ARN.

        maxLength: 768

  - `memory_id: string`

    The ID of the memory that this version belongs to (`mem_...`). It stays valid as a filter after the memory is deleted.

    pattern: ^mem_(local_)?[0-9A-Za-z]{24}$

  - `memory_store_id: string`

    The ID of the memory store that this version belongs to (`memstore_...`).

    pattern: ^memstore_(local_)?[0-9A-Za-z]{24}$

  - `operation: BetaManagedAgentsMemoryVersionOperation`

    The kind of change this version records: `created`, `modified`, or `deleted`.

    - `"created"`

      The memory was created. This is the first version in every memory's history.

    - `"modified"`

      An update changed the memory's `content`, `path`, or both. Writes that the agent makes through the filesystem mount also appear as `modified`.

    - `"deleted"`

      The memory was deleted. The `content`, `content_size_bytes`, and `content_sha256` fields are `null` on this version. The preceding version, while it is retained, records the deleted content's size and hash.

  - `path: string or null`

    The memory's path at the time of this write. `null` when redacted.

  - `redacted_at: string or null`

    When the version was redacted, or `null` if it has not been redacted.

    format: date-time

  - `redacted_by: BetaManagedAgentsCallerIdentity or null`

    The caller that redacted this version, or `null` if it has not been redacted. The caller is never a session, because no memory tool can redact a version.

    - `BetaManagedAgentsPersonActor object`

      A person who signed in through an identity provider.

    - `BetaManagedAgentsRoleActor object`

      An IAM role.

    - `BetaManagedAgentsIAMUserActor object`

      An IAM user.

    - `BetaManagedAgentsRootUserActor object`

      The root user of an AWS account.
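
The `created_by` and `redacted_by` objects carry different fields depending on `type`. As a sketch for audit scripts, the hypothetical `actor_key_fields` helper below maps each `type` to the fields a client might use to group changes by actor. The choice of fields is an assumption, not something the API prescribes.

```bash
# Hypothetical helper, not part of the API.
# Usage: actor_key_fields TYPE
# Assumption: these fields are a reasonable grouping key for each actor type.
actor_key_fields() {
  case "$1" in
    session_actor)   echo "session_id" ;;      # appears only in created_by
    person_actor)    echo "issuer subject" ;;  # subject is scoped to its issuer
    role_actor)      echo "role_id" ;;
    iam_user_actor)  echo "iam_user_id" ;;     # unchanged when the user is renamed
    root_user_actor) echo "arn" ;;             # the only identifying field
    *)               return 1 ;;               # unrecognized type
  esac
}

actor_key_fields iam_user_actor  # prints "iam_user_id"
```

Preferring `iam_user_id` over `arn` keeps one user's history together across a rename.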

#### Example

```bash
curl "https://bedrock.$AWS_REGION.amazonaws.com/anthropic/v1/memory_stores/$MEMORY_STORE_ID/memory_versions/$MEMORY_VERSION_ID/redact" \
    -X POST \
    -H 'anthropic-version: 2026-10-21' \
    -H 'anthropic-beta: managed-agents-2026-04-01' \
    --aws-sigv4 "aws:amz:$AWS_REGION:bedrock" \
    --user "$AWS_ACCESS_KEY_ID:$AWS_SECRET_ACCESS_KEY" \
    -H "x-amz-security-token: $AWS_SESSION_TOKEN"
```

##### Response (200)

```json
{
  "id": "memver_011CZkZBJq5dWxk9fVLNcPht",
  "content": null,
  "content_sha256": "ba7936d94c84d948a2232088f78228f175df6a8353b2d5bc9228eee5794a0024",
  "content_size_bytes": 28,
  "created_at": "2026-03-15T10:00:00Z",
  "created_by": {
    "session_id": "sesn_011CZkZAtmR3yMPDzynEDxu7",
    "session_thread_id": "sthr_011CZkZVWa6oJjw1rgXZpnBt",
    "tool_use_id": "sevt_011CZkZHLu7fYzm1hXNPeRjv",
    "type": "session_actor"
  },
  "memory_id": "mem_011CZkZ9X2dpNyB6YbtxvB6e",
  "memory_store_id": "memstore_01Wf3kQ8tZxB2mVr7HcJ4aNd",
  "operation": "created",
  "path": "/preferences/formatting.md",
  "redacted_at": null,
  "redacted_by": null,
  "type": "memory_version"
}
```
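
To confirm that a redaction took effect, a script can check a version's JSON for the state described under Returns: `redacted_at` is set and the four cleared fields are `null`. This is a minimal sketch using text matching, assuming each key and its value appear on the same line. The `confirm_redacted` helper and the sample timestamp are hypothetical.

```bash
# Hypothetical helper, not part of the API.
# Reads a memory version as JSON on stdin; succeeds if it looks redacted.
# Assumption: each key and its value are on the same line.
confirm_redacted() {
  body=$(cat)
  # redacted_at must be a string, not null.
  printf '%s\n' "$body" | grep -Eq '"redacted_at"[[:space:]]*:[[:space:]]*"' || return 1
  # Every field that redaction clears must be null.
  for field in content content_sha256 content_size_bytes path; do
    printf '%s\n' "$body" | grep -Eq "\"$field\"[[:space:]]*:[[:space:]]*null" || return 1
  done
}

# Trimmed, made-up version object for illustration.
sample='{"content": null, "content_sha256": null, "content_size_bytes": null,
"path": null, "redacted_at": "2026-03-16T10:00:00Z"}'
printf '%s\n' "$sample" | confirm_redacted && echo "redacted"  # prints "redacted"
```

The body of a retrieve request for the same version can be piped into the helper. A JSON parser such as `jq` is more robust than text matching for production use.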