---
title: Memory Stores
url: https://platform.claude.com/docs/en/api/beta/memory_stores
---

# Memory Stores

See the [Amazon Bedrock version](/docs/en/api/http/beta/bedrock/memory_stores.md) of this page.

## Create a Memory Store

**POST** `/v1/memory_stores`

Creates a memory store: a named container for agent memories, scoped to a workspace.

### Headers

- `"anthropic-version": optional string`

  The version of the Claude API you want to use.

  Read more about [versioning and our version history](https://platform.claude.com/docs/en/api/versioning?sdk=http).

- `"anthropic-beta": optional array of AnthropicBeta`

  This endpoint is in beta: requests must send `agent-memory-2026-07-22` or `managed-agents-2026-04-01` in this header.

  - `string`

  - `"computer-use-2024-10-22"`

  - `"computer-use-2025-01-24"`

  - `"output-128k-2025-02-19"`

  - `"mcp-client-2025-04-04"`

  - `"mcp-client-2025-11-20"`

  - `"dev-full-thinking-2025-05-14"`

  - `"interleaved-thinking-2025-05-14"`

  - `"code-execution-2025-05-22"`

  - `"context-1m-2025-08-07"`

  - `"context-management-2025-06-27"`

  - `"model-context-window-exceeded-2025-08-26"`

  - `"fast-mode-2026-02-01"`

  - `"output-300k-2026-03-24"`

  - `"user-profiles-2026-03-24"`

  - `"user-profiles-2026-08-18"`

  - `"user-profiles-2026-09-04"`

  - `"advisor-tool-2026-03-01"`

  - `"managed-agents-2026-04-01"`

  - `"dreaming-2026-04-21"`

  - `"thinking-token-count-2026-05-13"`

  - `"server-side-fallback-2026-06-01"`

  - `"server-side-fallback-2026-07-01"`

  - `"fallback-credit-2026-06-01"`

  - `"fallback-credit-2026-07-01"`

  - `"agent-memory-2026-07-22"`

  - `"mid-conversation-tool-changes-2026-07-01"`

  - `"compact-2026-01-12"`

  - `"computer-use-2025-11-24"`

  - `"mcp-tunnels-2026-06-22"`

  - `"structured-outputs-2025-11-13"`

  - `"task-budgets-2026-03-13"`

  - `"thinking-display-updates-2026-08-18"`

  - `"mid-conversation-output-config-2026-07-01"`

  - `"thinking-binding-controls-2026-08-01"`

  - `"mid-conversation-system-clear-at-2026-08-21"`

  - `"compact-2026-09-04"`

  - `"inline-tools-2026-09-15"`

  - `"mcp-client-2026-09-15"`

  - `"ce-plugins-2026-09-01"`

  - `"spend-limit-reads-2026-09-26"`

  - `"telemetry-destinations-2026-08-11"`

  - `"webhooks-2026-10-07"`

  - `"admin-user-sign-out-2026-10-08"`

  - `"message-threads-2026-08-12"`

  - `"analytics-usage-cost-2026-08-24"`

  - `"experimental-claude-tag-2026-10-21"`

  - `"admin-ip-allowlist-2026-10-22"`

  - `"ce-claude-code-managed-settings-2026-10-06"`

  - `"ce-connectors-2026-09-16"`

  - `"ce-project-tags-2026-10-09"`

  - `"efs-2026-10-01"`

  - `"google-managed-data-controls-2026-09-01"`

  - `"mcp-client-2026-11-21"`

  - `"platform-efs-attestation-2026-11-05"`

  - `"resumption-2026-10-08"`

  - `"thinking-display-titles-2026-12-01"`

  - `"user-profiles-billing-2026-10-01"`

- `"anthropic-workspace-id": optional string`

  Optional header to select the Workspace for this request. The value is a Workspace ID (for example, `wrkspc_011CZkZaBF1tNoB5wlCeusgy`).

  Only needed for credentials that can act on more than one Workspace. A credential that belongs to a specific Workspace may omit it; if sent, it must match that Workspace.
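
A minimal sketch of a wrapper that sends the headers above and adds `anthropic-workspace-id` only when you have a Workspace to select. The function name `memory_api` and the `ANTHROPIC_WORKSPACE_ID` variable are hypothetical. The header values match this page's examples.

```bash
# Hypothetical helper: call an endpoint with the shared headers.
# Usage: memory_api ENDPOINT [extra curl arguments...]
memory_api() {
  local endpoint="$1"
  shift

  # ANTHROPIC_WORKSPACE_ID is an assumed variable name. Send the header only when it is set.
  if [ -n "${ANTHROPIC_WORKSPACE_ID:-}" ]; then
    set -- "$@" -H "anthropic-workspace-id: $ANTHROPIC_WORKSPACE_ID"
  fi

  curl "https://api.anthropic.com$endpoint" \
      -H 'anthropic-version: 2026-10-21' \
      -H 'anthropic-beta: agent-memory-2026-07-22' \
      -H "Authorization: Bearer $ANTHROPIC_API_KEY" \
      "$@"
}
```

With a credential that belongs to one Workspace, leave the variable unset and call, for example, `memory_api /v1/memory_stores`.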

### Body parameters

- `name: string`

  The name of the memory store, 1 to 255 characters long, without control characters. Names don't have to be unique in a workspace.

  In a session, the store's directory under `/mnt/memory/` is based on this name. The name is lowercased and every run of characters other than ASCII letters and digits becomes one hyphen. The session's memory store resource gives the exact path in `mount_path`.

  See the [memory guide](https://platform.claude.com/docs/en/managed-agents/memory?sdk=http#how-the-agent-accesses-memory) to learn more about how agents access memory stores.

  minLength: 1, maxLength: 255

- `description: optional string`

  Free-text description of what the store contains, up to 1,024 characters. Included in the agent's system prompt when the store is attached, so word it to be useful to the agent.

  maxLength: 1024

- `metadata: optional map[string]`

  Key-value pairs for your own use, such as the end user that the store belongs to. The agent doesn't see them.

  A store has at most 16 pairs. Keys are 1 to 64 characters long, and values are at most 512 characters long.
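
The rule that turns `name` into a directory name can be sketched as follows. The function name `mount_slug` is hypothetical, and the sketch applies only the two steps described for `name`. It assumes nothing else happens, such as trimming leading or trailing hyphens, so use the session's `mount_path` when you need the exact path.

```bash
# Hypothetical helper: approximate the directory name derived from a store name.
# Assumption: only the two documented steps are applied (no trimming of hyphens).
mount_slug() {
  # 1. Lowercase ASCII letters.
  # 2. Replace each run of characters other than a-z and 0-9 with one hyphen.
  printf '%s\n' "$1" \
    | LC_ALL=C tr 'A-Z' 'a-z' \
    | LC_ALL=C sed 's/[^a-z0-9][^a-z0-9]*/-/g'
}

mount_slug 'User Preferences'     # user-preferences
mount_slug 'Q3 // Support Notes'  # q3-support-notes
```

Under this rule, different names can map to the same slug: `User Preferences` and `user_preferences` both become `user-preferences`.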

### Returns

- `BetaManagedAgentsMemoryStore object`

  A `memory_store`: a named container for agent memories, scoped to a workspace. Attach a store to a session via `resources[]` to mount it as a directory the agent can read and write.

  - `type: "memory_store"`

  - `id: string`

    The unique ID of the memory store (`memstore_...`). Use it to attach the store to a session.

  - `archived_at: string or null`

    When the memory store was archived, in RFC 3339 format, or `null` if it hasn't been archived.

    Archiving can't be undone. An archived store can't be attached to new sessions. You can't create or update its memories or update the store. You can still read and delete its memories, redact their versions, and delete the store.

    See the [memory guide](https://platform.claude.com/docs/en/managed-agents/memory?sdk=http#archive-a-store) to learn more about archiving.

    format: date-time

  - `created_at: string`

    When the memory store was created, in RFC 3339 format.

    format: date-time

  - `description: string`

    Free-text description of what the store contains, up to 1,024 characters. Included in the agent's system prompt when the store is attached, so word it to be useful to the agent. Empty string when unset.

  - `metadata: map[string]`

    Key-value pairs for your own use, such as the end user that the store belongs to.

    A store has at most 16 pairs. Keys are 1 to 64 characters long, and values are at most 512 characters long. You can't filter lists by metadata.

  - `name: string`

    Human-readable name for the store, 1 to 255 characters long. The store's mount-path slug under `/mnt/memory/` is derived from this name.

  - `updated_at: string`

    When the memory store was last changed, in RFC 3339 format.

    Changing the store's `name`, `description`, or `metadata` updates this timestamp, as does archiving the store. Changes to the store's memories don't.

    format: date-time

### Example

```bash
curl https://api.anthropic.com/v1/memory_stores \
    -H 'Content-Type: application/json' \
    -H 'anthropic-version: 2026-10-21' \
    -H 'anthropic-beta: agent-memory-2026-07-22' \
    -H "Authorization: Bearer $ANTHROPIC_API_KEY" \
    -d '{
          "name": "x"
        }'
```

#### Response (200)

```json
{
  "id": "id",
  "archived_at": "2019-12-27T18:11:19.117Z",
  "created_at": "2019-12-27T18:11:19.117Z",
  "description": "description",
  "metadata": {
    "foo": "string"
  },
  "name": "name",
  "type": "memory_store",
  "updated_at": "2019-12-27T18:11:19.117Z"
}
```
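
A sketch of a request that sets all three body parameters. The function name `create_preferences_store` and the `end_user_id` metadata pair are hypothetical. The name and description are sample values.

```bash
# Hypothetical helper: create a store with a name, a description, and metadata.
# The description goes into the agent's system prompt; the agent doesn't see the metadata.
# "end_user_id" is an illustrative key, not one the API defines.
create_preferences_store() {
  curl https://api.anthropic.com/v1/memory_stores \
      -H 'Content-Type: application/json' \
      -H 'anthropic-version: 2026-10-21' \
      -H 'anthropic-beta: agent-memory-2026-07-22' \
      -H "Authorization: Bearer $ANTHROPIC_API_KEY" \
      -d '{
            "name": "User Preferences",
            "description": "Per-user preferences and project context.",
            "metadata": {"end_user_id": "user-123"}
          }'
}
```

Names don't have to be unique, so keep the returned `id` to refer to the store later.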

### Example (Claude Platform on AWS)

```bash
curl https://aws-external-anthropic.$AWS_REGION.api.aws/v1/memory_stores \
    -H 'Content-Type: application/json' \
    -H 'anthropic-version: 2026-10-21' \
    -H 'anthropic-beta: agent-memory-2026-07-22' \
    --aws-sigv4 "aws:amz:$AWS_REGION:aws-external-anthropic" \
    --user "$AWS_ACCESS_KEY_ID:$AWS_SECRET_ACCESS_KEY" \
    -H "x-amz-security-token: $AWS_SESSION_TOKEN" \
    -H "anthropic-workspace-id: $ANTHROPIC_AWS_WORKSPACE_ID" \
    -d '{
          "name": "x"
        }'
```

### Example (Google Cloud, Anthropic managed)

```bash
curl https://claude.googleapis.com/v1/projects/$ANTHROPIC_GOOGLE_CLOUD_PROJECT/locations/global/workspaces/$ANTHROPIC_GOOGLE_CLOUD_WORKSPACE_ID/invoke/v1/memory_stores \
    -H 'Content-Type: application/json' \
    -H 'anthropic-version: 2026-10-21' \
    -H 'anthropic-beta: agent-memory-2026-07-22' \
    -H "Authorization: Bearer $(gcloud auth application-default print-access-token)" \
    -d '{
          "name": "x"
        }'
```

## List Memory Stores

**GET** `/v1/memory_stores`

Lists memory stores, newest first, one page at a time.

### Query parameters

- `"created_at[gte]": optional string`

  Return only memory stores created at or after this time.

  format: date-time

- `"created_at[lte]": optional string`

  Return only memory stores created at or before this time.

  format: date-time

- `include_archived: optional boolean`

  When `true`, archived stores are included in the results. Defaults to `false` (archived stores are excluded).

- `limit: optional number`

  Maximum number of stores to return per page. Must be between 1 and 100. Defaults to 20 when omitted.

  format: int32, maximum: 100

- `page: optional string`

  The `next_page` value from a previous response, to get the next page. Omit it to get the first page.
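
A minimal sketch of combining these filters in one request. The function name `list_stores_between` is hypothetical. It assumes the server accepts percent-encoded brackets (`%5B`, `%5D`) in parameter names, as is usual for query strings.

```bash
# Hypothetical helper: list up to 50 stores, archived ones included, created in a time range.
# Usage: list_stores_between START END
# -G sends the data as a query string. --data-urlencode encodes only the value,
# so the brackets in the parameter names are encoded by hand.
list_stores_between() {
  curl -G https://api.anthropic.com/v1/memory_stores \
      --data-urlencode "created_at%5Bgte%5D=$1" \
      --data-urlencode "created_at%5Blte%5D=$2" \
      -d 'include_archived=true' \
      -d 'limit=50' \
      -H 'anthropic-version: 2026-10-21' \
      -H 'anthropic-beta: agent-memory-2026-07-22' \
      -H "Authorization: Bearer $ANTHROPIC_API_KEY"
}
```

For example, call `list_stores_between 2026-03-01T00:00:00Z 2026-03-31T23:59:59Z`. Encoding the values matters for timestamps with an offset such as `+02:00`, because an unencoded `+` in a query string is often read as a space.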

### Headers

- `"anthropic-version": optional string`

  The version of the Claude API you want to use.

  Read more about [versioning and our version history](https://platform.claude.com/docs/en/api/versioning?sdk=http).

- `"anthropic-beta": optional array of AnthropicBeta`

  This endpoint is in beta: requests must send `agent-memory-2026-07-22` or `managed-agents-2026-04-01` in this header.

  - `string`

  - `"computer-use-2024-10-22"`

  - `"computer-use-2025-01-24"`

  - `"output-128k-2025-02-19"`

  - `"mcp-client-2025-04-04"`

  - `"mcp-client-2025-11-20"`

  - `"dev-full-thinking-2025-05-14"`

  - `"interleaved-thinking-2025-05-14"`

  - `"code-execution-2025-05-22"`

  - `"context-1m-2025-08-07"`

  - `"context-management-2025-06-27"`

  - `"model-context-window-exceeded-2025-08-26"`

  - `"fast-mode-2026-02-01"`

  - `"output-300k-2026-03-24"`

  - `"user-profiles-2026-03-24"`

  - `"user-profiles-2026-08-18"`

  - `"user-profiles-2026-09-04"`

  - `"advisor-tool-2026-03-01"`

  - `"managed-agents-2026-04-01"`

  - `"dreaming-2026-04-21"`

  - `"thinking-token-count-2026-05-13"`

  - `"server-side-fallback-2026-06-01"`

  - `"server-side-fallback-2026-07-01"`

  - `"fallback-credit-2026-06-01"`

  - `"fallback-credit-2026-07-01"`

  - `"agent-memory-2026-07-22"`

  - `"mid-conversation-tool-changes-2026-07-01"`

  - `"compact-2026-01-12"`

  - `"computer-use-2025-11-24"`

  - `"mcp-tunnels-2026-06-22"`

  - `"structured-outputs-2025-11-13"`

  - `"task-budgets-2026-03-13"`

  - `"thinking-display-updates-2026-08-18"`

  - `"mid-conversation-output-config-2026-07-01"`

  - `"thinking-binding-controls-2026-08-01"`

  - `"mid-conversation-system-clear-at-2026-08-21"`

  - `"compact-2026-09-04"`

  - `"inline-tools-2026-09-15"`

  - `"mcp-client-2026-09-15"`

  - `"ce-plugins-2026-09-01"`

  - `"spend-limit-reads-2026-09-26"`

  - `"telemetry-destinations-2026-08-11"`

  - `"webhooks-2026-10-07"`

  - `"admin-user-sign-out-2026-10-08"`

  - `"message-threads-2026-08-12"`

  - `"analytics-usage-cost-2026-08-24"`

  - `"experimental-claude-tag-2026-10-21"`

  - `"admin-ip-allowlist-2026-10-22"`

  - `"ce-claude-code-managed-settings-2026-10-06"`

  - `"ce-connectors-2026-09-16"`

  - `"ce-project-tags-2026-10-09"`

  - `"efs-2026-10-01"`

  - `"google-managed-data-controls-2026-09-01"`

  - `"mcp-client-2026-11-21"`

  - `"platform-efs-attestation-2026-11-05"`

  - `"resumption-2026-10-08"`

  - `"thinking-display-titles-2026-12-01"`

  - `"user-profiles-billing-2026-10-01"`

- `"anthropic-workspace-id": optional string`

  Optional header to select the Workspace for this request. The value is a Workspace ID (for example, `wrkspc_011CZkZaBF1tNoB5wlCeusgy`).

  Only needed for credentials that can act on more than one Workspace. A credential that belongs to a specific Workspace may omit it; if sent, it must match that Workspace.

### Returns

- `data: optional array of BetaManagedAgentsMemoryStore`

  Memory stores on this page, newest first. Empty when there are no stores matching the filters.

  - `type: "memory_store"`

  - `id: string`

    The unique ID of the memory store (`memstore_...`). Use it to attach the store to a session.

  - `archived_at: string or null`

    When the memory store was archived, in RFC 3339 format, or `null` if it hasn't been archived.

    Archiving can't be undone. An archived store can't be attached to new sessions. You can't create or update its memories or update the store. You can still read and delete its memories, redact their versions, and delete the store.

    See the [memory guide](https://platform.claude.com/docs/en/managed-agents/memory?sdk=http#archive-a-store) to learn more about archiving.

    format: date-time

  - `created_at: string`

    When the memory store was created, in RFC 3339 format.

    format: date-time

  - `description: string`

    Free-text description of what the store contains, up to 1,024 characters. Included in the agent's system prompt when the store is attached, so word it to be useful to the agent. Empty string when unset.

  - `metadata: map[string]`

    Key-value pairs for your own use, such as the end user that the store belongs to.

    A store has at most 16 pairs. Keys are 1 to 64 characters long, and values are at most 512 characters long. You can't filter lists by metadata.

  - `name: string`

    Human-readable name for the store, 1 to 255 characters long. The store's mount-path slug under `/mnt/memory/` is derived from this name.

  - `updated_at: string`

    When the memory store was last changed, in RFC 3339 format.

    Changing the store's `name`, `description`, or `metadata` updates this timestamp, as does archiving the store. Changes to the store's memories don't.

    format: date-time

- `next_page: optional string or null`

  The value to pass as `page` to get the next page, or `null` if there are no more results.
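
One way to walk every page is to pass each `next_page` value back as `page` until it is `null`. This sketch assumes `jq` is installed, and the function name `list_all_store_ids` is hypothetical.

```bash
# Hypothetical helper: print the ID of every non-archived store, one per line. Assumes jq.
list_all_store_ids() {
  local page='' body

  while :; do
    # Omit `page` on the first request; URL-encode it afterwards.
    set -- -d 'limit=100'
    if [ -n "$page" ]; then
      set -- "$@" --data-urlencode "page=$page"
    fi

    # -f makes curl exit with a nonzero status on HTTP errors.
    body=$(curl -fsS -G https://api.anthropic.com/v1/memory_stores "$@" \
        -H 'anthropic-version: 2026-10-21' \
        -H 'anthropic-beta: agent-memory-2026-07-22' \
        -H "Authorization: Bearer $ANTHROPIC_API_KEY") || return 1

    printf '%s' "$body" | jq -r '(.data // [])[].id'

    # A null or missing next_page yields an empty string, which ends the loop.
    page=$(printf '%s' "$body" | jq -r '.next_page // empty')
    [ -n "$page" ] || break
  done
}
```

Treat the page value as opaque. It can contain characters such as `=`, so the sketch URL-encodes it.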

### Example

```bash
curl https://api.anthropic.com/v1/memory_stores \
    -H 'anthropic-version: 2026-10-21' \
    -H 'anthropic-beta: agent-memory-2026-07-22' \
    -H "Authorization: Bearer $ANTHROPIC_API_KEY"
```

#### Response (200)

```json
{
  "data": [
    {
      "id": "memstore_01Wf3kQ8tZxB2mVr7HcJ4aNd",
      "archived_at": null,
      "created_at": "2026-03-15T10:00:00Z",
      "description": "Per-user preferences and project context.",
      "metadata": {},
      "name": "User Preferences",
      "type": "memory_store",
      "updated_at": "2026-03-15T10:00:00Z"
    }
  ],
  "next_page": "page_MjAyNS0wNS0xNFQwMDowMDowMFo="
}
```

### Example (Claude Platform on AWS)

```bash
curl https://aws-external-anthropic.$AWS_REGION.api.aws/v1/memory_stores \
    -H 'anthropic-version: 2026-10-21' \
    -H 'anthropic-beta: agent-memory-2026-07-22' \
    --aws-sigv4 "aws:amz:$AWS_REGION:aws-external-anthropic" \
    --user "$AWS_ACCESS_KEY_ID:$AWS_SECRET_ACCESS_KEY" \
    -H "x-amz-security-token: $AWS_SESSION_TOKEN" \
    -H "anthropic-workspace-id: $ANTHROPIC_AWS_WORKSPACE_ID"
```

### Example (Google Cloud, Anthropic managed)

```bash
curl https://claude.googleapis.com/v1/projects/$ANTHROPIC_GOOGLE_CLOUD_PROJECT/locations/global/workspaces/$ANTHROPIC_GOOGLE_CLOUD_WORKSPACE_ID/invoke/v1/memory_stores \
    -H 'anthropic-version: 2026-10-21' \
    -H 'anthropic-beta: agent-memory-2026-07-22' \
    -H "Authorization: Bearer $(gcloud auth application-default print-access-token)"
```

## Retrieve a Memory Store

**GET** `/v1/memory_stores/{memory_store_id}`

Retrieves a memory store by its ID.

### Path parameters

- `memory_store_id: string`

  The ID of the memory store to retrieve (`memstore_...`).

### Headers

- `"anthropic-version": optional string`

  The version of the Claude API you want to use.

  Read more about [versioning and our version history](https://platform.claude.com/docs/en/api/versioning?sdk=http).

- `"anthropic-beta": optional array of AnthropicBeta`

  This endpoint is in beta: requests must send `agent-memory-2026-07-22` or `managed-agents-2026-04-01` in this header.

  - `string`

  - `"computer-use-2024-10-22"`

  - `"computer-use-2025-01-24"`

  - `"output-128k-2025-02-19"`

  - `"mcp-client-2025-04-04"`

  - `"mcp-client-2025-11-20"`

  - `"dev-full-thinking-2025-05-14"`

  - `"interleaved-thinking-2025-05-14"`

  - `"code-execution-2025-05-22"`

  - `"context-1m-2025-08-07"`

  - `"context-management-2025-06-27"`

  - `"model-context-window-exceeded-2025-08-26"`

  - `"fast-mode-2026-02-01"`

  - `"output-300k-2026-03-24"`

  - `"user-profiles-2026-03-24"`

  - `"user-profiles-2026-08-18"`

  - `"user-profiles-2026-09-04"`

  - `"advisor-tool-2026-03-01"`

  - `"managed-agents-2026-04-01"`

  - `"dreaming-2026-04-21"`

  - `"thinking-token-count-2026-05-13"`

  - `"server-side-fallback-2026-06-01"`

  - `"server-side-fallback-2026-07-01"`

  - `"fallback-credit-2026-06-01"`

  - `"fallback-credit-2026-07-01"`

  - `"agent-memory-2026-07-22"`

  - `"mid-conversation-tool-changes-2026-07-01"`

  - `"compact-2026-01-12"`

  - `"computer-use-2025-11-24"`

  - `"mcp-tunnels-2026-06-22"`

  - `"structured-outputs-2025-11-13"`

  - `"task-budgets-2026-03-13"`

  - `"thinking-display-updates-2026-08-18"`

  - `"mid-conversation-output-config-2026-07-01"`

  - `"thinking-binding-controls-2026-08-01"`

  - `"mid-conversation-system-clear-at-2026-08-21"`

  - `"compact-2026-09-04"`

  - `"inline-tools-2026-09-15"`

  - `"mcp-client-2026-09-15"`

  - `"ce-plugins-2026-09-01"`

  - `"spend-limit-reads-2026-09-26"`

  - `"telemetry-destinations-2026-08-11"`

  - `"webhooks-2026-10-07"`

  - `"admin-user-sign-out-2026-10-08"`

  - `"message-threads-2026-08-12"`

  - `"analytics-usage-cost-2026-08-24"`

  - `"experimental-claude-tag-2026-10-21"`

  - `"admin-ip-allowlist-2026-10-22"`

  - `"ce-claude-code-managed-settings-2026-10-06"`

  - `"ce-connectors-2026-09-16"`

  - `"ce-project-tags-2026-10-09"`

  - `"efs-2026-10-01"`

  - `"google-managed-data-controls-2026-09-01"`

  - `"mcp-client-2026-11-21"`

  - `"platform-efs-attestation-2026-11-05"`

  - `"resumption-2026-10-08"`

  - `"thinking-display-titles-2026-12-01"`

  - `"user-profiles-billing-2026-10-01"`

- `"anthropic-workspace-id": optional string`

  Optional header to select the Workspace for this request. The value is a Workspace ID (for example, `wrkspc_011CZkZaBF1tNoB5wlCeusgy`).

  Only needed for credentials that can act on more than one Workspace. A credential that belongs to a specific Workspace may omit it; if sent, it must match that Workspace.

### Returns

- `BetaManagedAgentsMemoryStore object`

  A `memory_store`: a named container for agent memories, scoped to a workspace. Attach a store to a session via `resources[]` to mount it as a directory the agent can read and write.

  - `type: "memory_store"`

  - `id: string`

    The unique ID of the memory store (`memstore_...`). Use it to attach the store to a session.

  - `archived_at: string or null`

    When the memory store was archived, in RFC 3339 format, or `null` if it hasn't been archived.

    Archiving can't be undone. An archived store can't be attached to new sessions. You can't create or update its memories or update the store. You can still read and delete its memories, redact their versions, and delete the store.

    See the [memory guide](https://platform.claude.com/docs/en/managed-agents/memory?sdk=http#archive-a-store) to learn more about archiving.

    format: date-time

  - `created_at: string`

    When the memory store was created, in RFC 3339 format.

    format: date-time

  - `description: string`

    Free-text description of what the store contains, up to 1,024 characters. Included in the agent's system prompt when the store is attached, so word it to be useful to the agent. Empty string when unset.

  - `metadata: map[string]`

    Key-value pairs for your own use, such as the end user that the store belongs to.

    A store has at most 16 pairs. Keys are 1 to 64 characters long, and values are at most 512 characters long. You can't filter lists by metadata.

  - `name: string`

    Human-readable name for the store, 1 to 255 characters long. The store's mount-path slug under `/mnt/memory/` is derived from this name.

  - `updated_at: string`

    When the memory store was last changed, in RFC 3339 format.

    Changing the store's `name`, `description`, or `metadata` updates this timestamp, as does archiving the store. Changes to the store's memories don't.

    format: date-time

### Example

```bash
curl https://api.anthropic.com/v1/memory_stores/$MEMORY_STORE_ID \
    -H 'anthropic-version: 2026-10-21' \
    -H 'anthropic-beta: agent-memory-2026-07-22' \
    -H "Authorization: Bearer $ANTHROPIC_API_KEY"
```

#### Response (200)

```json
{
  "id": "id",
  "archived_at": "2019-12-27T18:11:19.117Z",
  "created_at": "2019-12-27T18:11:19.117Z",
  "description": "description",
  "metadata": {
    "foo": "string"
  },
  "name": "name",
  "type": "memory_store",
  "updated_at": "2019-12-27T18:11:19.117Z"
}
```
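
Because an archived store can't be updated or attached to new sessions, you might check `archived_at` first. This sketch assumes `jq` is installed. The function name `store_is_archived` and its exit codes are hypothetical.

```bash
# Hypothetical helper. Assumes jq.
# Exit status: 0 if the store is archived, 1 if it isn't, 2 if the request failed.
store_is_archived() {
  local body

  body=$(curl -fsS "https://api.anthropic.com/v1/memory_stores/$1" \
      -H 'anthropic-version: 2026-10-21' \
      -H 'anthropic-beta: agent-memory-2026-07-22' \
      -H "Authorization: Bearer $ANTHROPIC_API_KEY") || return 2

  # jq -e exits 0 when the result is true and 1 when it is false.
  printf '%s' "$body" | jq -e '.archived_at != null' > /dev/null
}
```

The store could still be archived between this check and your next request, so handle errors from that request too.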

### Example (Claude Platform on AWS)

```bash
curl https://aws-external-anthropic.$AWS_REGION.api.aws/v1/memory_stores/$MEMORY_STORE_ID \
    -H 'anthropic-version: 2026-10-21' \
    -H 'anthropic-beta: agent-memory-2026-07-22' \
    --aws-sigv4 "aws:amz:$AWS_REGION:aws-external-anthropic" \
    --user "$AWS_ACCESS_KEY_ID:$AWS_SECRET_ACCESS_KEY" \
    -H "x-amz-security-token: $AWS_SESSION_TOKEN" \
    -H "anthropic-workspace-id: $ANTHROPIC_AWS_WORKSPACE_ID"
```

### Example (Google Cloud, Anthropic managed)

```bash
curl https://claude.googleapis.com/v1/projects/$ANTHROPIC_GOOGLE_CLOUD_PROJECT/locations/global/workspaces/$ANTHROPIC_GOOGLE_CLOUD_WORKSPACE_ID/invoke/v1/memory_stores/$MEMORY_STORE_ID \
    -H 'anthropic-version: 2026-10-21' \
    -H 'anthropic-beta: agent-memory-2026-07-22' \
    -H "Authorization: Bearer $(gcloud auth application-default print-access-token)"
```

## Update a Memory Store

**POST** `/v1/memory_stores/{memory_store_id}`

Updates a memory store's `name`, `description`, or `metadata`.

### Path parameters

- `memory_store_id: string`

  The ID of the memory store to update (`memstore_...`).

  The request fails with HTTP status 400 if the store is archived.
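
A minimal sketch of handling that status code. The function name `update_store` is hypothetical. The sketch assumes a 400 can have other causes, such as an invalid body, so it doesn't treat the status as proof that the store is archived.

```bash
# Hypothetical helper: send an update and report the outcome from the HTTP status.
# Usage: update_store MEMORY_STORE_ID JSON_BODY
update_store() {
  local code

  # Discard the response body and capture only the status code.
  code=$(curl -sS -o /dev/null -w '%{http_code}' \
      "https://api.anthropic.com/v1/memory_stores/$1" \
      -H 'Content-Type: application/json' \
      -H 'anthropic-version: 2026-10-21' \
      -H 'anthropic-beta: agent-memory-2026-07-22' \
      -H "Authorization: Bearer $ANTHROPIC_API_KEY" \
      -d "$2") || return 1

  case "$code" in
    200) echo "updated $1" ;;
    # Assumption: a 400 may also mean the body was invalid.
    400) echo "rejected: $1 may be archived, or the body may be invalid" >&2; return 1 ;;
    *) echo "unexpected status $code" >&2; return 1 ;;
  esac
}
```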

### Headers

- `"anthropic-version": optional string`

  The version of the Claude API you want to use.

  Read more about [versioning and our version history](https://platform.claude.com/docs/en/api/versioning?sdk=http).

- `"anthropic-beta": optional array of AnthropicBeta`

  This endpoint is in beta: requests must send `agent-memory-2026-07-22` or `managed-agents-2026-04-01` in this header.

  - `string`

  - `"computer-use-2024-10-22"`

  - `"computer-use-2025-01-24"`

  - `"output-128k-2025-02-19"`

  - `"mcp-client-2025-04-04"`

  - `"mcp-client-2025-11-20"`

  - `"dev-full-thinking-2025-05-14"`

  - `"interleaved-thinking-2025-05-14"`

  - `"code-execution-2025-05-22"`

  - `"context-1m-2025-08-07"`

  - `"context-management-2025-06-27"`

  - `"model-context-window-exceeded-2025-08-26"`

  - `"fast-mode-2026-02-01"`

  - `"output-300k-2026-03-24"`

  - `"user-profiles-2026-03-24"`

  - `"user-profiles-2026-08-18"`

  - `"user-profiles-2026-09-04"`

  - `"advisor-tool-2026-03-01"`

  - `"managed-agents-2026-04-01"`

  - `"dreaming-2026-04-21"`

  - `"thinking-token-count-2026-05-13"`

  - `"server-side-fallback-2026-06-01"`

  - `"server-side-fallback-2026-07-01"`

  - `"fallback-credit-2026-06-01"`

  - `"fallback-credit-2026-07-01"`

  - `"agent-memory-2026-07-22"`

  - `"mid-conversation-tool-changes-2026-07-01"`

  - `"compact-2026-01-12"`

  - `"computer-use-2025-11-24"`

  - `"mcp-tunnels-2026-06-22"`

  - `"structured-outputs-2025-11-13"`

  - `"task-budgets-2026-03-13"`

  - `"thinking-display-updates-2026-08-18"`

  - `"mid-conversation-output-config-2026-07-01"`

  - `"thinking-binding-controls-2026-08-01"`

  - `"mid-conversation-system-clear-at-2026-08-21"`

  - `"compact-2026-09-04"`

  - `"inline-tools-2026-09-15"`

  - `"mcp-client-2026-09-15"`

  - `"ce-plugins-2026-09-01"`

  - `"spend-limit-reads-2026-09-26"`

  - `"telemetry-destinations-2026-08-11"`

  - `"webhooks-2026-10-07"`

  - `"admin-user-sign-out-2026-10-08"`

  - `"message-threads-2026-08-12"`

  - `"analytics-usage-cost-2026-08-24"`

  - `"experimental-claude-tag-2026-10-21"`

  - `"admin-ip-allowlist-2026-10-22"`

  - `"ce-claude-code-managed-settings-2026-10-06"`

  - `"ce-connectors-2026-09-16"`

  - `"ce-project-tags-2026-10-09"`

  - `"efs-2026-10-01"`

  - `"google-managed-data-controls-2026-09-01"`

  - `"mcp-client-2026-11-21"`

  - `"platform-efs-attestation-2026-11-05"`

  - `"resumption-2026-10-08"`

  - `"thinking-display-titles-2026-12-01"`

  - `"user-profiles-billing-2026-10-01"`

- `"anthropic-workspace-id": optional string`

  Optional header to select the Workspace for this request. The value is a Workspace ID (for example, `wrkspc_011CZkZaBF1tNoB5wlCeusgy`).

  Only needed for credentials that can act on more than one Workspace. A credential that belongs to a specific Workspace may omit it; if sent, it must match that Workspace.

### Body parameters

- `description: optional string or null`

  New description for the store, up to 1,024 characters. Pass an empty string to clear it.

  maxLength: 1024

- `metadata: optional map[string] or null`

  Changes to apply to the memory store's metadata. Keys you leave out keep their values.

  Set a key to a string to add or replace it, or to `null` to remove it. After the change, the metadata can hold at most 16 key-value pairs. Keys are 1 to 64 characters long, and values are at most 512 characters long.

- `name: optional string or null`

  The new name of the memory store, 1 to 255 characters long, without control characters.

  Sessions created after the change use the new name for the store's directory under `/mnt/memory/`.

  minLength: 1, maxLength: 255
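
The `metadata` merge rules can be previewed locally before you send an update. This sketch mirrors the rules described above and isn't the server's implementation. It assumes `jq` is installed, and the function name `preview_metadata` is hypothetical.

```bash
# Hypothetical helper: show the metadata that should result from an update. Assumes jq.
# Usage: preview_metadata CURRENT_JSON CHANGES_JSON
preview_metadata() {
  jq -cnS --argjson current "$1" --argjson changes "$2" '
    # Keys in $changes override $current; keys set to null are then dropped.
    ($current + $changes | with_entries(select(.value != null))) as $merged
    # The 16-pair limit applies to the result of the change.
    | if ($merged | length) > 16 then error("more than 16 pairs") else $merged end'
}
```

With hypothetical keys, `preview_metadata '{"team":"support","tier":"free"}' '{"tier":null,"region":"eu"}'` prints `{"region":"eu","team":"support"}`: `team` is kept, `tier` is removed, and `region` is added.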

### Returns

- `BetaManagedAgentsMemoryStore object`

  A `memory_store`: a named container for agent memories, scoped to a workspace. Attach a store to a session via `resources[]` to mount it as a directory the agent can read and write.

  - `type: "memory_store"`

  - `id: string`

    The unique ID of the memory store (`memstore_...`). Use it to attach the store to a session.

  - `archived_at: string or null`

    When the memory store was archived, in RFC 3339 format, or `null` if it hasn't been archived.

    Archiving can't be undone. An archived store can't be attached to new sessions. You can't create or update its memories or update the store. You can still read and delete its memories, redact their versions, and delete the store.

    See the [memory guide](https://platform.claude.com/docs/en/managed-agents/memory?sdk=http#archive-a-store) to learn more about archiving.

    format: date-time

  - `created_at: string`

    When the memory store was created, in RFC 3339 format.

    format: date-time

  - `description: string`

    Free-text description of what the store contains, up to 1,024 characters. Included in the agent's system prompt when the store is attached, so word it to be useful to the agent. Empty string when unset.

  - `metadata: map[string]`

    Key-value pairs for your own use, such as the end user that the store belongs to.

    A store has at most 16 pairs. Keys are 1 to 64 characters long, and values are at most 512 characters long. You can't filter lists by metadata.

  - `name: string`

    Human-readable name for the store, 1 to 255 characters long. The store's mount-path slug under `/mnt/memory/` is derived from this name.

  - `updated_at: string`

    When the memory store was last changed, in RFC 3339 format.

    Changing the store's `name`, `description`, or `metadata` updates this timestamp, as does archiving the store. Changes to the store's memories don't.

    format: date-time

### Example

```bash
curl https://api.anthropic.com/v1/memory_stores/$MEMORY_STORE_ID \
    -H 'Content-Type: application/json' \
    -H 'anthropic-version: 2026-10-21' \
    -H 'anthropic-beta: agent-memory-2026-07-22' \
    -H "Authorization: Bearer $ANTHROPIC_API_KEY" \
    -d '{}'
```

#### Response (200)

```json
{
  "id": "id",
  "archived_at": "2019-12-27T18:11:19.117Z",
  "created_at": "2019-12-27T18:11:19.117Z",
  "description": "description",
  "metadata": {
    "foo": "string"
  },
  "name": "name",
  "type": "memory_store",
  "updated_at": "2019-12-27T18:11:19.117Z"
}
```
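
A sketch of an update with a non-empty body that renames the store, clears its description, and changes two metadata keys. The function name `rename_and_retag_store`, the new name, and the `region` and `tier` keys are hypothetical.

```bash
# Hypothetical helper. Usage: rename_and_retag_store MEMORY_STORE_ID
# - An empty description clears the existing one.
# - "region" is added or replaced, "tier" is removed, and other keys keep their values.
# The name and metadata keys are illustrative.
rename_and_retag_store() {
  curl "https://api.anthropic.com/v1/memory_stores/$1" \
      -H 'Content-Type: application/json' \
      -H 'anthropic-version: 2026-10-21' \
      -H 'anthropic-beta: agent-memory-2026-07-22' \
      -H "Authorization: Bearer $ANTHROPIC_API_KEY" \
      -d '{
            "name": "Project Context",
            "description": "",
            "metadata": {"region": "eu", "tier": null}
          }'
}
```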

### Example (Claude Platform on AWS)

```bash
curl https://aws-external-anthropic.$AWS_REGION.api.aws/v1/memory_stores/$MEMORY_STORE_ID \
    -H 'Content-Type: application/json' \
    -H 'anthropic-version: 2026-10-21' \
    -H 'anthropic-beta: agent-memory-2026-07-22' \
    --aws-sigv4 "aws:amz:$AWS_REGION:aws-external-anthropic" \
    --user "$AWS_ACCESS_KEY_ID:$AWS_SECRET_ACCESS_KEY" \
    -H "x-amz-security-token: $AWS_SESSION_TOKEN" \
    -H "anthropic-workspace-id: $ANTHROPIC_AWS_WORKSPACE_ID" \
    -d '{}'
```

### Example (Google Cloud, Anthropic managed)

```bash
curl https://claude.googleapis.com/v1/projects/$ANTHROPIC_GOOGLE_CLOUD_PROJECT/locations/global/workspaces/$ANTHROPIC_GOOGLE_CLOUD_WORKSPACE_ID/invoke/v1/memory_stores/$MEMORY_STORE_ID \
    -H 'Content-Type: application/json' \
    -H 'anthropic-version: 2026-10-21' \
    -H 'anthropic-beta: agent-memory-2026-07-22' \
    -H "Authorization: Bearer $(gcloud auth application-default print-access-token)" \
    -d '{}'
```

## Delete a Memory Store

**DELETE** `/v1/memory_stores/{memory_store_id}`

Permanently deletes a memory store.

### Path parameters

- `memory_store_id: string`

  The ID of the memory store to delete (`memstore_...`).

  Deleting a store also deletes all its memories and memory versions. Deletion can't be undone.

### Headers

- `"anthropic-version": optional string`

  The version of the Claude API you want to use.

  Read more about [versioning and our version history](https://platform.claude.com/docs/en/api/versioning?sdk=http).

- `"anthropic-beta": optional array of AnthropicBeta`

  This endpoint is in beta: requests must send `agent-memory-2026-07-22` or `managed-agents-2026-04-01` in this header.

  - `string`

  - `"computer-use-2024-10-22"`

  - `"computer-use-2025-01-24"`

  - `"output-128k-2025-02-19"`

  - `"mcp-client-2025-04-04"`

  - `"mcp-client-2025-11-20"`

  - `"dev-full-thinking-2025-05-14"`

  - `"interleaved-thinking-2025-05-14"`

  - `"code-execution-2025-05-22"`

  - `"context-1m-2025-08-07"`

  - `"context-management-2025-06-27"`

  - `"model-context-window-exceeded-2025-08-26"`

  - `"fast-mode-2026-02-01"`

  - `"output-300k-2026-03-24"`

  - `"user-profiles-2026-03-24"`

  - `"user-profiles-2026-08-18"`

  - `"user-profiles-2026-09-04"`

  - `"advisor-tool-2026-03-01"`

  - `"managed-agents-2026-04-01"`

  - `"dreaming-2026-04-21"`

  - `"thinking-token-count-2026-05-13"`

  - `"server-side-fallback-2026-06-01"`

  - `"server-side-fallback-2026-07-01"`

  - `"fallback-credit-2026-06-01"`

  - `"fallback-credit-2026-07-01"`

  - `"agent-memory-2026-07-22"`

  - `"mid-conversation-tool-changes-2026-07-01"`

  - `"compact-2026-01-12"`

  - `"computer-use-2025-11-24"`

  - `"mcp-tunnels-2026-06-22"`

  - `"structured-outputs-2025-11-13"`

  - `"task-budgets-2026-03-13"`

  - `"thinking-display-updates-2026-08-18"`

  - `"mid-conversation-output-config-2026-07-01"`

  - `"thinking-binding-controls-2026-08-01"`

  - `"mid-conversation-system-clear-at-2026-08-21"`

  - `"compact-2026-09-04"`

  - `"inline-tools-2026-09-15"`

  - `"mcp-client-2026-09-15"`

  - `"ce-plugins-2026-09-01"`

  - `"spend-limit-reads-2026-09-26"`

  - `"telemetry-destinations-2026-08-11"`

  - `"webhooks-2026-10-07"`

  - `"admin-user-sign-out-2026-10-08"`

  - `"message-threads-2026-08-12"`

  - `"analytics-usage-cost-2026-08-24"`

  - `"experimental-claude-tag-2026-10-21"`

  - `"admin-ip-allowlist-2026-10-22"`

  - `"ce-claude-code-managed-settings-2026-10-06"`

  - `"ce-connectors-2026-09-16"`

  - `"ce-project-tags-2026-10-09"`

  - `"efs-2026-10-01"`

  - `"google-managed-data-controls-2026-09-01"`

  - `"mcp-client-2026-11-21"`

  - `"platform-efs-attestation-2026-11-05"`

  - `"resumption-2026-10-08"`

  - `"thinking-display-titles-2026-12-01"`

  - `"user-profiles-billing-2026-10-01"`

- `"anthropic-workspace-id": optional string`

  Optional header to select the Workspace for this request. The value is a Workspace ID (for example, `wrkspc_011CZkZaBF1tNoB5wlCeusgy`).

  Only needed for credentials that can act on more than one Workspace. A credential that belongs to a specific Workspace may omit it; if sent, it must match that Workspace.

### Returns

- `BetaManagedAgentsDeletedMemoryStore object`

  Confirmation that a `memory_store` was deleted.

  - `type: "memory_store_deleted"`

  - `memory_store_id: string`

    ID of the deleted memory store (a `memstore_...` identifier). The store and all its memories and versions are no longer retrievable.

  - `id: string`

    **Deprecated**: Use `memory_store_id` instead.

    ID of the deleted memory store (a `memstore_...` identifier). The store and all its memories and versions are no longer retrievable.
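
As a sketch of consuming this response, the function below deletes a store and confirms the result by reading `memory_store_id` rather than the deprecated `id`. The name `delete_store` is hypothetical, and the `sed` extraction assumes the ID contains no quote characters; a JSON parser such as `jq` is more robust.

```bash
# Hypothetical helper: delete_store STORE_ID
# Succeeds only if the response names the store that was requested.
delete_store() {
  local store_id="$1" response deleted
  response=$(curl -sS --fail -X DELETE \
      "https://api.anthropic.com/v1/memory_stores/$store_id" \
      -H 'anthropic-version: 2026-10-21' \
      -H 'anthropic-beta: agent-memory-2026-07-22' \
      -H "Authorization: Bearer $ANTHROPIC_API_KEY") || return 1
  # Assumption: the ID contains no quotes, so a simple pattern can extract it.
  deleted=$(printf '%s\n' "$response" |
      sed -n 's/.*"memory_store_id" *: *"\([^"]*\)".*/\1/p')
  [ "$deleted" = "$store_id" ]
}
```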

### Example

```bash
curl https://api.anthropic.com/v1/memory_stores/$MEMORY_STORE_ID \
    -X DELETE \
    -H 'anthropic-version: 2026-10-21' \
    -H 'anthropic-beta: agent-memory-2026-07-22' \
    -H "Authorization: Bearer $ANTHROPIC_API_KEY"
```

#### Response (200)

```json
{
  "id": "id",
  "memory_store_id": "memory_store_id",
  "type": "memory_store_deleted"
}
```

### Example (Claude Platform on AWS)

```bash
curl https://aws-external-anthropic.$AWS_REGION.api.aws/v1/memory_stores/$MEMORY_STORE_ID \
    -X DELETE \
    -H 'anthropic-version: 2026-10-21' \
    -H 'anthropic-beta: agent-memory-2026-07-22' \
    --aws-sigv4 "aws:amz:$AWS_REGION:aws-external-anthropic" \
    --user "$AWS_ACCESS_KEY_ID:$AWS_SECRET_ACCESS_KEY" \
    -H "x-amz-security-token: $AWS_SESSION_TOKEN" \
    -H "anthropic-workspace-id: $ANTHROPIC_AWS_WORKSPACE_ID"
```

### Example (Google Cloud, Anthropic managed)

```bash
curl https://claude.googleapis.com/v1/projects/$ANTHROPIC_GOOGLE_CLOUD_PROJECT/locations/global/workspaces/$ANTHROPIC_GOOGLE_CLOUD_WORKSPACE_ID/invoke/v1/memory_stores/$MEMORY_STORE_ID \
    -X DELETE \
    -H 'anthropic-version: 2026-10-21' \
    -H 'anthropic-beta: agent-memory-2026-07-22' \
    -H "Authorization: Bearer $(gcloud auth application-default print-access-token)"
```

## Archive a Memory Store

**POST** `/v1/memory_stores/{memory_store_id}/archive`

Archive a memory store and return the archived store.

### Path parameters

- `memory_store_id: string`

  The ID of the memory store to archive (`memstore_...`).

  Archiving can't be undone. Archiving a store that is already archived returns it unchanged.

### Headers

- `"anthropic-version": optional string`

  The version of the Claude API you want to use.

  See the [versioning documentation](https://platform.claude.com/docs/en/api/versioning?sdk=http) for details and the version history.

- `"anthropic-beta": optional array of AnthropicBeta`

  This endpoint is in beta: requests must send `agent-memory-2026-07-22` or `managed-agents-2026-04-01` in this header.

  - `string`

  - `"computer-use-2024-10-22"`

  - `"computer-use-2025-01-24"`

  - `"output-128k-2025-02-19"`

  - `"mcp-client-2025-04-04"`

  - `"mcp-client-2025-11-20"`

  - `"dev-full-thinking-2025-05-14"`

  - `"interleaved-thinking-2025-05-14"`

  - `"code-execution-2025-05-22"`

  - `"context-1m-2025-08-07"`

  - `"context-management-2025-06-27"`

  - `"model-context-window-exceeded-2025-08-26"`

  - `"fast-mode-2026-02-01"`

  - `"output-300k-2026-03-24"`

  - `"user-profiles-2026-03-24"`

  - `"user-profiles-2026-08-18"`

  - `"user-profiles-2026-09-04"`

  - `"advisor-tool-2026-03-01"`

  - `"managed-agents-2026-04-01"`

  - `"dreaming-2026-04-21"`

  - `"thinking-token-count-2026-05-13"`

  - `"server-side-fallback-2026-06-01"`

  - `"server-side-fallback-2026-07-01"`

  - `"fallback-credit-2026-06-01"`

  - `"fallback-credit-2026-07-01"`

  - `"agent-memory-2026-07-22"`

  - `"mid-conversation-tool-changes-2026-07-01"`

  - `"compact-2026-01-12"`

  - `"computer-use-2025-11-24"`

  - `"mcp-tunnels-2026-06-22"`

  - `"structured-outputs-2025-11-13"`

  - `"task-budgets-2026-03-13"`

  - `"thinking-display-updates-2026-08-18"`

  - `"mid-conversation-output-config-2026-07-01"`

  - `"thinking-binding-controls-2026-08-01"`

  - `"mid-conversation-system-clear-at-2026-08-21"`

  - `"compact-2026-09-04"`

  - `"inline-tools-2026-09-15"`

  - `"mcp-client-2026-09-15"`

  - `"ce-plugins-2026-09-01"`

  - `"spend-limit-reads-2026-09-26"`

  - `"telemetry-destinations-2026-08-11"`

  - `"webhooks-2026-10-07"`

  - `"admin-user-sign-out-2026-10-08"`

  - `"message-threads-2026-08-12"`

  - `"analytics-usage-cost-2026-08-24"`

  - `"experimental-claude-tag-2026-10-21"`

  - `"admin-ip-allowlist-2026-10-22"`

  - `"ce-claude-code-managed-settings-2026-10-06"`

  - `"ce-connectors-2026-09-16"`

  - `"ce-project-tags-2026-10-09"`

  - `"efs-2026-10-01"`

  - `"google-managed-data-controls-2026-09-01"`

  - `"mcp-client-2026-11-21"`

  - `"platform-efs-attestation-2026-11-05"`

  - `"resumption-2026-10-08"`

  - `"thinking-display-titles-2026-12-01"`

  - `"user-profiles-billing-2026-10-01"`

- `"anthropic-workspace-id": optional string`

  Optional header to select the Workspace for this request. The value is a Workspace ID (for example, `wrkspc_011CZkZaBF1tNoB5wlCeusgy`).

  Only needed for credentials that can act on more than one Workspace. A credential that belongs to a specific Workspace may omit it; if sent, it must match that Workspace.

### Returns

- `BetaManagedAgentsMemoryStore object`

  A `memory_store`: a named container for agent memories, scoped to a workspace. Attach a store to a session via `resources[]` to mount it as a directory the agent can read and write.

  - `type: "memory_store"`

  - `id: string`

    The unique ID of the memory store (`memstore_...`). Use it to attach the store to a session.

  - `archived_at: string or null`

    When the memory store was archived, in RFC 3339 format, or `null` if it hasn't been archived.

    Archiving can't be undone. After a store is archived, you can't attach it to new sessions, update it, or create or update its memories. You can still read and delete its memories, redact their versions, and delete the store.

    See the [memory guide](https://platform.claude.com/docs/en/managed-agents/memory?sdk=http#archive-a-store) to learn more about archiving.

    format: date-time

  - `created_at: string`

    When the memory store was created, in RFC 3339 format.

    format: date-time

  - `description: string`

    Free-text description of what the store contains, up to 1,024 characters. Included in the agent's system prompt when the store is attached, so word it to be useful to the agent. Empty string when unset.

  - `metadata: map[string]`

    Key-value pairs for your own use, such as the end user that the store belongs to.

    A store has at most 16 pairs. Keys are 1 to 64 characters long, and values are at most 512 characters long. You can't filter lists by metadata.

  - `name: string`

    Human-readable name for the store, 1 to 255 characters long. The store's mount-path slug under `/mnt/memory/` is derived from this name.

  - `updated_at: string`

    When the memory store was last changed, in RFC 3339 format.

    Archiving the store or changing its `name`, `description`, or `metadata` updates this timestamp. Changes to the store's memories don't.

    format: date-time
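
Because archiving an already archived store returns it unchanged, the request should be safe to retry. The sketch below relies on that, then checks that `archived_at` came back non-null. The name `archive_store` and the retry count are illustrative assumptions, and the `sed` extraction assumes no `metadata` key is also named `archived_at`.

```bash
# Hypothetical helper: archive_store STORE_ID
# Prints the archive timestamp, or fails if the request fails or archived_at is null.
archive_store() {
  local response archived_at
  # --retry 3 is an arbitrary choice; curl retries only on transient errors.
  response=$(curl -sS --fail --retry 3 -X POST \
      "https://api.anthropic.com/v1/memory_stores/$1/archive" \
      -H 'Content-Length: 0' \
      -H 'anthropic-version: 2026-10-21' \
      -H 'anthropic-beta: agent-memory-2026-07-22' \
      -H "Authorization: Bearer $ANTHROPIC_API_KEY") || return 1
  # Matches only a quoted value, so a null archived_at yields an empty string.
  # Assumption: no metadata key is named archived_at.
  archived_at=$(printf '%s\n' "$response" |
      sed -n 's/.*"archived_at" *: *"\([^"]*\)".*/\1/p')
  [ -n "$archived_at" ] || return 1
  printf '%s\n' "$archived_at"
}
```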

### Example

```bash
curl https://api.anthropic.com/v1/memory_stores/$MEMORY_STORE_ID/archive \
    -X POST \
    -H 'Content-Length: 0' \
    -H 'anthropic-version: 2026-10-21' \
    -H 'anthropic-beta: agent-memory-2026-07-22' \
    -H "Authorization: Bearer $ANTHROPIC_API_KEY"
```

#### Response (200)

```json
{
  "id": "id",
  "archived_at": "2019-12-27T18:11:19.117Z",
  "created_at": "2019-12-27T18:11:19.117Z",
  "description": "description",
  "metadata": {
    "foo": "string"
  },
  "name": "name",
  "type": "memory_store",
  "updated_at": "2019-12-27T18:11:19.117Z"
}
```

### Example (Claude Platform on AWS)

```bash
curl https://aws-external-anthropic.$AWS_REGION.api.aws/v1/memory_stores/$MEMORY_STORE_ID/archive \
    -X POST \
    -H 'anthropic-version: 2026-10-21' \
    -H 'anthropic-beta: agent-memory-2026-07-22' \
    --aws-sigv4 "aws:amz:$AWS_REGION:aws-external-anthropic" \
    --user "$AWS_ACCESS_KEY_ID:$AWS_SECRET_ACCESS_KEY" \
    -H "x-amz-security-token: $AWS_SESSION_TOKEN" \
    -H "anthropic-workspace-id: $ANTHROPIC_AWS_WORKSPACE_ID"
```

### Example (Google Cloud, Anthropic managed)

```bash
curl https://claude.googleapis.com/v1/projects/$ANTHROPIC_GOOGLE_CLOUD_PROJECT/locations/global/workspaces/$ANTHROPIC_GOOGLE_CLOUD_WORKSPACE_ID/invoke/v1/memory_stores/$MEMORY_STORE_ID/archive \
    -X POST \
    -H 'Content-Length: 0' \
    -H 'anthropic-version: 2026-10-21' \
    -H 'anthropic-beta: agent-memory-2026-07-22' \
    -H "Authorization: Bearer $(gcloud auth application-default print-access-token)"
```

## Domain types

### Beta Managed Agents Deleted Memory Store

- `BetaManagedAgentsDeletedMemoryStore object`

  Confirmation that a `memory_store` was deleted.

  - `type: "memory_store_deleted"`

  - `memory_store_id: string`

    ID of the deleted memory store (a `memstore_...` identifier). The store and all its memories and versions are no longer retrievable.

  - `id: string`

    **Deprecated**: Use `memory_store_id` instead.

    ID of the deleted memory store (a `memstore_...` identifier). The store and all its memories and versions are no longer retrievable.

### Beta Managed Agents Memory Store

- `BetaManagedAgentsMemoryStore object`

  A `memory_store`: a named container for agent memories, scoped to a workspace. Attach a store to a session via `resources[]` to mount it as a directory the agent can read and write.

  - `type: "memory_store"`

  - `id: string`

    The unique ID of the memory store (`memstore_...`). Use it to attach the store to a session.

  - `archived_at: string or null`

    When the memory store was archived, in RFC 3339 format, or `null` if it hasn't been archived.

    Archiving can't be undone. After a store is archived, you can't attach it to new sessions, update it, or create or update its memories. You can still read and delete its memories, redact their versions, and delete the store.

    See the [memory guide](https://platform.claude.com/docs/en/managed-agents/memory?sdk=http#archive-a-store) to learn more about archiving.

    format: date-time

  - `created_at: string`

    When the memory store was created, in RFC 3339 format.

    format: date-time

  - `description: string`

    Free-text description of what the store contains, up to 1,024 characters. Included in the agent's system prompt when the store is attached, so word it to be useful to the agent. Empty string when unset.

  - `metadata: map[string]`

    Key-value pairs for your own use, such as the end user that the store belongs to.

    A store has at most 16 pairs. Keys are 1 to 64 characters long, and values are at most 512 characters long. You can't filter lists by metadata.

  - `name: string`

    Human-readable name for the store, 1 to 255 characters long. The store's mount-path slug under `/mnt/memory/` is derived from this name.

  - `updated_at: string`

    When the memory store was last changed, in RFC 3339 format.

    Archiving the store or changing its `name`, `description`, or `metadata` updates this timestamp. Changes to the store's memories don't.

    format: date-time
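
The `metadata` limits can be checked locally before sending a request. This is a rough sketch: `check_metadata` is a hypothetical name, and the shell's character count depends on the locale, so run it in a UTF-8 locale for non-ASCII text.

```bash
# Hypothetical helper: check_metadata KEY VALUE [KEY VALUE ...]
check_metadata() {
  if [ $(( $# % 2 )) -ne 0 ]; then
    echo 'expected alternating keys and values' >&2; return 1
  fi
  if [ $(( $# / 2 )) -gt 16 ]; then
    echo 'more than 16 pairs' >&2; return 1
  fi
  while [ "$#" -gt 0 ]; do
    # ${#var} is locale-dependent.
    if [ "${#1}" -lt 1 ] || [ "${#1}" -gt 64 ]; then
      echo "key must be 1 to 64 characters: $1" >&2; return 1
    fi
    if [ "${#2}" -gt 512 ]; then
      echo "value longer than 512 characters for key: $1" >&2; return 1
    fi
    shift 2
  done
}
```

For example, `check_metadata end_user user_123` succeeds, while a 65-character key is rejected.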

## Memory Stores › Memories

### Create a Memory

**POST** `/v1/memory_stores/{memory_store_id}/memories`

Create a memory at a given path in a memory store.

#### Path parameters

- `memory_store_id: string`

  The ID of the memory store to create the memory in (`memstore_...`).

#### Query parameters

- `view: optional BetaManagedAgentsMemoryView`

  Whether a `memory` or `memory_version` in the response includes its `content`. Defaults to `full` on retrieve operations and to `basic` on list, create, and update operations.

  With `full`, list operations return at most 20 items per page.

  - `"basic"`

    Return the object with `content` set to `null`. The `content_size_bytes` and `content_sha256` fields remain populated, so sync clients can diff without fetching content.

  - `"full"`

    Return the object with `content` populated. On list endpoints, `view=full` caps `limit` at 20.
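
Create operations default to `basic`, so the response omits the content you just wrote. A minimal sketch of requesting it back with `view=full`, where `create_memory_full` is a hypothetical name and the request body is assumed to be a JSON file with `content` and `path` fields:

```bash
# Hypothetical helper: create_memory_full STORE_ID BODY_FILE
# Assumption: BODY_FILE holds valid JSON such as {"content": "...", "path": "/notes/todo.md"}.
create_memory_full() {
  # The URL is quoted so the shell does not treat "?" as a glob character.
  curl -sS --fail \
      "https://api.anthropic.com/v1/memory_stores/$1/memories?view=full" \
      -H 'Content-Type: application/json' \
      -H 'anthropic-version: 2026-10-21' \
      -H 'anthropic-beta: agent-memory-2026-07-22' \
      -H "Authorization: Bearer $ANTHROPIC_API_KEY" \
      --data-binary "@$2"
}
```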

#### Headers

- `"anthropic-version": optional string`

  The version of the Claude API you want to use.

  See the [versioning documentation](https://platform.claude.com/docs/en/api/versioning?sdk=http) for details and the version history.

- `"anthropic-beta": optional array of AnthropicBeta`

  This endpoint is in beta: requests must send `agent-memory-2026-07-22` or `managed-agents-2026-04-01` in this header.

  - `string`

  - `"computer-use-2024-10-22"`

  - `"computer-use-2025-01-24"`

  - `"output-128k-2025-02-19"`

  - `"mcp-client-2025-04-04"`

  - `"mcp-client-2025-11-20"`

  - `"dev-full-thinking-2025-05-14"`

  - `"interleaved-thinking-2025-05-14"`

  - `"code-execution-2025-05-22"`

  - `"context-1m-2025-08-07"`

  - `"context-management-2025-06-27"`

  - `"model-context-window-exceeded-2025-08-26"`

  - `"fast-mode-2026-02-01"`

  - `"output-300k-2026-03-24"`

  - `"user-profiles-2026-03-24"`

  - `"user-profiles-2026-08-18"`

  - `"user-profiles-2026-09-04"`

  - `"advisor-tool-2026-03-01"`

  - `"managed-agents-2026-04-01"`

  - `"dreaming-2026-04-21"`

  - `"thinking-token-count-2026-05-13"`

  - `"server-side-fallback-2026-06-01"`

  - `"server-side-fallback-2026-07-01"`

  - `"fallback-credit-2026-06-01"`

  - `"fallback-credit-2026-07-01"`

  - `"agent-memory-2026-07-22"`

  - `"mid-conversation-tool-changes-2026-07-01"`

  - `"compact-2026-01-12"`

  - `"computer-use-2025-11-24"`

  - `"mcp-tunnels-2026-06-22"`

  - `"structured-outputs-2025-11-13"`

  - `"task-budgets-2026-03-13"`

  - `"thinking-display-updates-2026-08-18"`

  - `"mid-conversation-output-config-2026-07-01"`

  - `"thinking-binding-controls-2026-08-01"`

  - `"mid-conversation-system-clear-at-2026-08-21"`

  - `"compact-2026-09-04"`

  - `"inline-tools-2026-09-15"`

  - `"mcp-client-2026-09-15"`

  - `"ce-plugins-2026-09-01"`

  - `"spend-limit-reads-2026-09-26"`

  - `"telemetry-destinations-2026-08-11"`

  - `"webhooks-2026-10-07"`

  - `"admin-user-sign-out-2026-10-08"`

  - `"message-threads-2026-08-12"`

  - `"analytics-usage-cost-2026-08-24"`

  - `"experimental-claude-tag-2026-10-21"`

  - `"admin-ip-allowlist-2026-10-22"`

  - `"ce-claude-code-managed-settings-2026-10-06"`

  - `"ce-connectors-2026-09-16"`

  - `"ce-project-tags-2026-10-09"`

  - `"efs-2026-10-01"`

  - `"google-managed-data-controls-2026-09-01"`

  - `"mcp-client-2026-11-21"`

  - `"platform-efs-attestation-2026-11-05"`

  - `"resumption-2026-10-08"`

  - `"thinking-display-titles-2026-12-01"`

  - `"user-profiles-billing-2026-10-01"`

- `"anthropic-workspace-id": optional string`

  Optional header to select the Workspace for this request. The value is a Workspace ID (for example, `wrkspc_011CZkZaBF1tNoB5wlCeusgy`).

  Only needed for credentials that can act on more than one Workspace. A credential that belongs to a specific Workspace may omit it; if sent, it must match that Workspace.

#### Body parameters

- `content: string or null`

  The UTF-8 text content of the new memory. Pass `""` to create an empty memory.

  The maximum size is 100 kB (102,400 bytes).

- `path: string`

  The path of the new memory, such as `/projects/foo/notes.md`. Paths are case-sensitive.

  A path starts with `/` and has 1 to 20 segments. A segment can't be empty and can't be `.` or `..`. A path can't contain control characters, format characters, or the line and paragraph separators U+2028 and U+2029. It must be in Unicode Normalization Form C and at most 1,024 bytes long.

  minLength: 2, maxLength: 1024, pattern: ^(/[^/ ]+)+$
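
Most of these rules can be checked before sending a request. The sketch below is a partial client-side check, not the server's validation: it applies the pattern as printed (which also excludes spaces) but skips format characters, U+2028, U+2029, and NFC normalization. The names `check_memory_path` and `check_memory_size` are hypothetical.

```bash
# Hypothetical helper: check_memory_path PATH
# Partial check only; format characters, U+2028/U+2029, and NFC are not tested.
check_memory_path() {
  local mem_path="$1"
  # At most 1,024 bytes (wc -c counts bytes, not characters).
  [ "$(printf '%s' "$mem_path" | wc -c)" -le 1024 ] || return 1
  # No control characters, including newlines.
  case "$mem_path" in *[[:cntrl:]]*) return 1 ;; esac
  # Leading slash and non-empty segments, per the documented pattern.
  printf '%s\n' "$mem_path" | grep -Eq '^(/[^/ ]+)+$' || return 1
  # No "." or ".." segments; the appended slash also catches the last segment.
  case "$mem_path/" in */./*|*/../*) return 1 ;; esac
  # Each segment starts with exactly one slash, so slashes count segments.
  [ "$(printf '%s' "$mem_path" | tr -cd '/' | wc -c)" -le 20 ]
}

# Hypothetical helper: check_memory_size FILE (content limit is 102,400 bytes)
check_memory_size() {
  [ "$(wc -c < "$1")" -le 102400 ]
}
```

For example, `/projects/foo/notes.md` passes, while `notes.md`, `/a//b`, and `/a/../b` are rejected.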

#### Returns

- `BetaManagedAgentsMemory object`

  A text document at a path inside a memory store.

  `content` is `null` when the response uses `view=basic`. `content_size_bytes` and `content_sha256` are always set, so you can detect changes without fetching the content. To retrieve, update, or delete a memory, pass its ID, which stays the same when its path changes.

  See the [memory guide](https://platform.claude.com/docs/en/managed-agents/memory?sdk=http#view-and-edit-memories) to learn more about working with memories.

  - `type: "memory"`

  - `id: string`

    The unique ID of the memory (`mem_...`). It stays the same when the memory's path changes.

    To retrieve, update, or delete the memory, pass this ID.

  - `content_sha256: string`

    Lowercase hex SHA-256 digest of the UTF-8 `content` bytes (64 characters). The server applies no normalization, so clients can compute the same hash locally for staleness checks and as the value for a `content_sha256` precondition on update. Always populated, regardless of `view`.

  - `content_size_bytes: number`

    The size of the memory's `content` in UTF-8 bytes. It is set regardless of `view`.

    format: int32

  - `created_at: string`

    When this memory was created, in RFC 3339 format.

    format: date-time

  - `memory_store_id: string`

    ID of the memory store this memory belongs to (a `memstore_...` value).

  - `memory_version_id: string`

    The ID of the memory version that holds the memory's current content (`memver_...`).

    Memory versions don't have a flag that marks the latest one. To identify the current version, compare each version's ID with this field.

    See the [memory guide](https://platform.claude.com/docs/en/managed-agents/memory?sdk=http#audit-memory-changes) to learn more about memory versions.

  - `path: string`

    Hierarchical path of the memory within the store, e.g. `/projects/foo/notes.md`. Always starts with `/`. Paths are case-sensitive and unique within a store. Maximum 1,024 bytes.

  - `updated_at: string`

    When the memory was last changed, in RFC 3339 format.

    To find out who made the change, look at `created_by` on the memory version that `memory_version_id` references.

    format: date-time

  - `content: optional string or null`

    The memory's UTF-8 text content, or `null` when the response uses `view=basic`.

    The maximum size is 100 kB (102,400 bytes).
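
Since the server hashes the raw UTF-8 bytes without normalization, `content_sha256` and `content_size_bytes` should be reproducible from a local copy. A small sketch, assuming GNU `sha256sum` is available (`shasum -a 256` is a common alternative) and the file is UTF-8 encoded; `local_fingerprint` is a hypothetical name.

```bash
# Hypothetical helper: local_fingerprint FILE
# Prints "<lowercase hex SHA-256> <size in bytes>" for the file's exact bytes.
# Assumption: FILE is UTF-8 and byte-identical to the content that was sent.
local_fingerprint() {
  local sha size
  sha=$(sha256sum < "$1" | cut -d ' ' -f 1)
  size=$(wc -c < "$1" | tr -d ' ')
  printf '%s %s\n' "$sha" "$size"
}
```

Hash the file directly instead of capturing it with `$(cat file)`: command substitution strips trailing newlines, which changes both values.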

#### Example

```bash
curl https://api.anthropic.com/v1/memory_stores/$MEMORY_STORE_ID/memories \
    -H 'Content-Type: application/json' \
    -H 'anthropic-version: 2026-10-21' \
    -H 'anthropic-beta: agent-memory-2026-07-22' \
    -H "Authorization: Bearer $ANTHROPIC_API_KEY" \
    -d '{
          "content": "content",
          "path": "/P"
        }'
```

##### Response (200)

```json
{
  "id": "id",
  "content_sha256": "content_sha256",
  "content_size_bytes": 0,
  "created_at": "2019-12-27T18:11:19.117Z",
  "memory_store_id": "memory_store_id",
  "memory_version_id": "memory_version_id",
  "path": "path",
  "type": "memory",
  "updated_at": "2019-12-27T18:11:19.117Z",
  "content": "content"
}
```

#### Example (Claude Platform on AWS)

```bash
curl https://aws-external-anthropic.$AWS_REGION.api.aws/v1/memory_stores/$MEMORY_STORE_ID/memories \
    -H 'Content-Type: application/json' \
    -H 'anthropic-version: 2026-10-21' \
    -H 'anthropic-beta: agent-memory-2026-07-22' \
    --aws-sigv4 "aws:amz:$AWS_REGION:aws-external-anthropic" \
    --user "$AWS_ACCESS_KEY_ID:$AWS_SECRET_ACCESS_KEY" \
    -H "x-amz-security-token: $AWS_SESSION_TOKEN" \
    -H "anthropic-workspace-id: $ANTHROPIC_AWS_WORKSPACE_ID" \
    -d '{
          "content": "content",
          "path": "/P"
        }'
```

#### Example (Google Cloud, Anthropic managed)

```bash
curl https://claude.googleapis.com/v1/projects/$ANTHROPIC_GOOGLE_CLOUD_PROJECT/locations/global/workspaces/$ANTHROPIC_GOOGLE_CLOUD_WORKSPACE_ID/invoke/v1/memory_stores/$MEMORY_STORE_ID/memories \
    -H 'Content-Type: application/json' \
    -H 'anthropic-version: 2026-10-21' \
    -H 'anthropic-beta: agent-memory-2026-07-22' \
    -H "Authorization: Bearer $(gcloud auth application-default print-access-token)" \
    -d '{
          "content": "content",
          "path": "/P"
        }'
```

### List Memories

**GET** `/v1/memory_stores/{memory_store_id}/memories`

List the memories in a memory store, optionally filtered by path prefix.

#### Path parameters

- `memory_store_id: string`

  The ID of the memory store to list memories from (`memstore_...`).

#### Query parameters

- `depth: optional number`

  How far below `path_prefix` to list. Defaults to `0`, which lists every memory below the prefix.

  Pass `1` to list only the direct children. Deeper memories are then grouped into `memory_prefix` items.

  format: int32, maximum: 1

- `limit: optional number`

  The maximum number of items to return per page, from 1 to 100. Defaults to 20.

  With `view=full`, a page holds at most 20 items. `memory` and `memory_prefix` items both count toward the limit.

  format: int32

- `page: optional string`

  The `next_page` value from a previous response, to get the next page. Omit it to get the first page.

- `path_prefix: optional string`

  Return only memories whose path starts with this prefix, such as `/notes/`. This value appears in request URLs. Do not include secrets or personally identifiable information.

  Omit it to list the whole store. The prefix must end with `/` and matches whole segments, so `/notes/` matches `/notes/todo.md` but not `/notes-archive/todo.md`.

- `view: optional BetaManagedAgentsMemoryView`

  Whether each memory in the response includes `content`. Defaults to `basic`, which sets it to `null`.

  With `full`, a page holds at most 20 items.

  - `"basic"`

    Return the object with `content` set to `null`. The `content_size_bytes` and `content_sha256` fields remain populated, so sync clients can diff without fetching content.

  - `"full"`

    Return the object with `content` populated. On list endpoints, `view=full` caps `limit` at 20.
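
One way to combine these parameters is to list a single directory level. This sketch checks for the required trailing `/` and lets `curl` URL-encode the prefix; `list_directory` is a hypothetical name, and the `limit` of 100 is simply the documented maximum.

```bash
# Hypothetical helper: list_directory STORE_ID PREFIX
list_directory() {
  # path_prefix must end with "/".
  case "$2" in
    */) ;;
    *) echo 'prefix must end with /' >&2; return 1 ;;
  esac
  # -G appends the data arguments to the URL as a query string on a GET request.
  curl -sS --fail -G \
      "https://api.anthropic.com/v1/memory_stores/$1/memories" \
      --data-urlencode "path_prefix=$2" \
      -d depth=1 \
      -d limit=100 \
      -H 'anthropic-version: 2026-10-21' \
      -H 'anthropic-beta: agent-memory-2026-07-22' \
      -H "Authorization: Bearer $ANTHROPIC_API_KEY"
}
```

For example, `list_directory "$MEMORY_STORE_ID" /notes/` requests the first page of direct children of `/notes/`.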

#### Headers

- `"anthropic-version": optional string`

  The version of the Claude API you want to use.

  See the [versioning documentation](https://platform.claude.com/docs/en/api/versioning?sdk=http) for details and the version history.

- `"anthropic-beta": optional array of AnthropicBeta`

  This endpoint is in beta: requests must send `agent-memory-2026-07-22` or `managed-agents-2026-04-01` in this header.

  - `string`

  - `"computer-use-2024-10-22"`

  - `"computer-use-2025-01-24"`

  - `"output-128k-2025-02-19"`

  - `"mcp-client-2025-04-04"`

  - `"mcp-client-2025-11-20"`

  - `"dev-full-thinking-2025-05-14"`

  - `"interleaved-thinking-2025-05-14"`

  - `"code-execution-2025-05-22"`

  - `"context-1m-2025-08-07"`

  - `"context-management-2025-06-27"`

  - `"model-context-window-exceeded-2025-08-26"`

  - `"fast-mode-2026-02-01"`

  - `"output-300k-2026-03-24"`

  - `"user-profiles-2026-03-24"`

  - `"user-profiles-2026-08-18"`

  - `"user-profiles-2026-09-04"`

  - `"advisor-tool-2026-03-01"`

  - `"managed-agents-2026-04-01"`

  - `"dreaming-2026-04-21"`

  - `"thinking-token-count-2026-05-13"`

  - `"server-side-fallback-2026-06-01"`

  - `"server-side-fallback-2026-07-01"`

  - `"fallback-credit-2026-06-01"`

  - `"fallback-credit-2026-07-01"`

  - `"agent-memory-2026-07-22"`

  - `"mid-conversation-tool-changes-2026-07-01"`

  - `"compact-2026-01-12"`

  - `"computer-use-2025-11-24"`

  - `"mcp-tunnels-2026-06-22"`

  - `"structured-outputs-2025-11-13"`

  - `"task-budgets-2026-03-13"`

  - `"thinking-display-updates-2026-08-18"`

  - `"mid-conversation-output-config-2026-07-01"`

  - `"thinking-binding-controls-2026-08-01"`

  - `"mid-conversation-system-clear-at-2026-08-21"`

  - `"compact-2026-09-04"`

  - `"inline-tools-2026-09-15"`

  - `"mcp-client-2026-09-15"`

  - `"ce-plugins-2026-09-01"`

  - `"spend-limit-reads-2026-09-26"`

  - `"telemetry-destinations-2026-08-11"`

  - `"webhooks-2026-10-07"`

  - `"admin-user-sign-out-2026-10-08"`

  - `"message-threads-2026-08-12"`

  - `"analytics-usage-cost-2026-08-24"`

  - `"experimental-claude-tag-2026-10-21"`

  - `"admin-ip-allowlist-2026-10-22"`

  - `"ce-claude-code-managed-settings-2026-10-06"`

  - `"ce-connectors-2026-09-16"`

  - `"ce-project-tags-2026-10-09"`

  - `"efs-2026-10-01"`

  - `"google-managed-data-controls-2026-09-01"`

  - `"mcp-client-2026-11-21"`

  - `"platform-efs-attestation-2026-11-05"`

  - `"resumption-2026-10-08"`

  - `"thinking-display-titles-2026-12-01"`

  - `"user-profiles-billing-2026-10-01"`

- `"anthropic-workspace-id": optional string`

  Optional header to select the Workspace for this request. The value is a Workspace ID (for example, `wrkspc_011CZkZaBF1tNoB5wlCeusgy`).

  Only needed for credentials that can act on more than one Workspace. A credential that belongs to a specific Workspace may omit it; if sent, it must match that Workspace.

#### Returns

- `data: optional array of BetaManagedAgentsMemoryListItem`

  One page of results. Each item is either a `memory` object or, when `depth` is `1`, a `memory_prefix` rollup marker. Items are returned in a stable, server-defined order.

  - `BetaManagedAgentsMemory object`

    A text document at a path inside a memory store.

    `content` is `null` when the response uses `view=basic`. `content_size_bytes` and `content_sha256` are always set, so you can detect changes without fetching the content. To retrieve, update, or delete a memory, pass its ID, which stays the same when its path changes.

    See the [memory guide](https://platform.claude.com/docs/en/managed-agents/memory?sdk=http#view-and-edit-memories) to learn more about working with memories.

    - `type: "memory"`

    - `id: string`

      The unique ID of the memory (`mem_...`). It stays the same when the memory's path changes.

      To retrieve, update, or delete the memory, pass this ID.

    - `content_sha256: string`

      Lowercase hex SHA-256 digest of the UTF-8 `content` bytes (64 characters). The server applies no normalization, so clients can compute the same hash locally for staleness checks and as the value for a `content_sha256` precondition on update. Always populated, regardless of `view`.

    - `content_size_bytes: number`

      The size of the memory's `content` in UTF-8 bytes. It is set regardless of `view`.

      format: int32

    - `created_at: string`

      When this memory was created, in RFC 3339 format.

      format: date-time

    - `memory_store_id: string`

      ID of the memory store this memory belongs to (a `memstore_...` value).

    - `memory_version_id: string`

      The ID of the memory version that holds the memory's current content (`memver_...`).

      Memory versions don't have a flag that marks the latest one. To identify the current version, compare each version's ID with this field.

      See the [memory guide](https://platform.claude.com/docs/en/managed-agents/memory?sdk=http#audit-memory-changes) to learn more about memory versions.

    - `path: string`

      Hierarchical path of the memory within the store, e.g. `/projects/foo/notes.md`. Always starts with `/`. Paths are case-sensitive and unique within a store. Maximum 1,024 bytes.

    - `updated_at: string`

      When the memory was last changed, in RFC 3339 format.

      To find out who made the change, look at `created_by` on the memory version that `memory_version_id` references.

      format: date-time

    - `content: optional string or null`

      The memory's UTF-8 text content, or `null` when the response uses `view=basic`.

      The maximum size is 100 kB (102,400 bytes).

  - `BetaManagedAgentsMemoryPrefix object`

    A directory marker that [List Memories](https://platform.claude.com/docs/en/api/beta/memory_stores/memories/list?sdk=http) returns instead of the memories below the requested `depth`.

    It stands for one or more memories whose paths start with `path`. It isn't a stored object and doesn't have an ID. Each marker counts toward the page `limit`.

    - `type: "memory_prefix"`

    - `path: string`

      The rolled-up path prefix, including a trailing `/` (e.g. `/projects/foo/`). Pass this value as `path_prefix` on a subsequent list call to drill into the directory.

- `next_page: optional string or null`

  The value to pass as `page` to get the next page, or `null` if there are no more results.
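
To illustrate how `memory_prefix` markers arise, the sketch below models a `depth=1` listing locally over a list of paths. It is an approximation of the documented behavior, not the server's implementation: `rollup_one_level` and the sample paths are hypothetical, and it keeps input order, whereas the real order is server-defined.

```bash
# Hypothetical model of depth=1: reads paths on stdin, takes the prefix as $1.
rollup_one_level() {
  awk -v prefix="$1" '
    index($0, prefix) == 1 {                 # keep paths that start with the prefix
      rest = substr($0, length(prefix) + 1)
      slash = index(rest, "/")
      if (slash == 0) {
        print "memory " $0                   # direct child
      } else {
        dir = prefix substr(rest, 1, slash)  # includes the trailing slash
        if (!seen[dir]++) print "memory_prefix " dir
      }
    }'
}

# Hypothetical sample paths.
printf '%s\n' /notes/todo.md /notes/2026/jan.md /notes/2026/feb.md /notes-archive/todo.md |
    rollup_one_level /notes/
# memory /notes/todo.md
# memory_prefix /notes/2026/
```

The two memories under `/notes/2026/` collapse into one marker, and `/notes-archive/todo.md` is excluded because the prefix matches whole segments.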

#### Example

```bash
curl https://api.anthropic.com/v1/memory_stores/$MEMORY_STORE_ID/memories \
    -H 'anthropic-version: 2026-10-21' \
    -H 'anthropic-beta: agent-memory-2026-07-22' \
    -H "Authorization: Bearer $ANTHROPIC_API_KEY"
```

##### Response (200)

```json
{
  "data": [
    {
      "id": "mem_011CZkZ9X2dpNyB6YbtxvB6e",
      "content_sha256": "ba7936d94c84d948a2232088f78228f175df6a8353b2d5bc9228eee5794a0024",
      "content_size_bytes": 28,
      "created_at": "2026-03-15T10:00:00Z",
      "memory_store_id": "memstore_01Wf3kQ8tZxB2mVr7HcJ4aNd",
      "memory_version_id": "memver_011CZkZBJq5dWxk9fVLNcPht",
      "path": "/preferences/formatting.md",
      "type": "memory",
      "updated_at": "2026-03-15T10:00:00Z",
      "content": null
    }
  ],
  "next_page": "page_MjAyNS0wNS0xNFQwMDowMDowMFo="
}
```
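
A non-null `next_page` means more results remain. A minimal pagination sketch that passes each cursor back as `page` until `next_page` is `null`; `list_all_memories` is a hypothetical name, and the `sed` extraction assumes the cursor contains no quote characters.

```bash
# Hypothetical helper: list_all_memories STORE_ID
# Prints the JSON body of every page in turn.
list_all_memories() {
  local store_id="$1" page='' body
  while :; do
    # Rebuild the query arguments; omit "page" on the first request.
    set -- -d limit=100
    if [ -n "$page" ]; then
      set -- "$@" --data-urlencode "page=$page"
    fi
    body=$(curl -sS --fail -G \
        "https://api.anthropic.com/v1/memory_stores/$store_id/memories" \
        "$@" \
        -H 'anthropic-version: 2026-10-21' \
        -H 'anthropic-beta: agent-memory-2026-07-22' \
        -H "Authorization: Bearer $ANTHROPIC_API_KEY") || return 1
    printf '%s\n' "$body"
    # Assumption: the cursor has no quotes. A null next_page yields an empty string.
    page=$(printf '%s\n' "$body" |
        sed -n 's/.*"next_page" *: *"\([^"]*\)".*/\1/p')
    [ -n "$page" ] || break
  done
}
```

The cursor is URL-encoded because it can contain characters such as `=`, as in the sample response.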

#### Example (Claude Platform on AWS)

```bash
curl https://aws-external-anthropic.$AWS_REGION.api.aws/v1/memory_stores/$MEMORY_STORE_ID/memories \
    -H 'anthropic-version: 2026-10-21' \
    -H 'anthropic-beta: agent-memory-2026-07-22' \
    --aws-sigv4 "aws:amz:$AWS_REGION:aws-external-anthropic" \
    --user "$AWS_ACCESS_KEY_ID:$AWS_SECRET_ACCESS_KEY" \
    -H "x-amz-security-token: $AWS_SESSION_TOKEN" \
    -H "anthropic-workspace-id: $ANTHROPIC_AWS_WORKSPACE_ID"
```

#### Example (Google Cloud, Anthropic managed)

```bash
curl https://claude.googleapis.com/v1/projects/$ANTHROPIC_GOOGLE_CLOUD_PROJECT/locations/global/workspaces/$ANTHROPIC_GOOGLE_CLOUD_WORKSPACE_ID/invoke/v1/memory_stores/$MEMORY_STORE_ID/memories \
    -H 'anthropic-version: 2026-10-21' \
    -H 'anthropic-beta: agent-memory-2026-07-22' \
    -H "Authorization: Bearer $(gcloud auth application-default print-access-token)"
```

### Retrieve a Memory

**GET** `/v1/memory_stores/{memory_store_id}/memories/{memory_id}`

Retrieve a single memory by its ID.

#### Path parameters

- `memory_store_id: string`

  The ID of the memory store that holds the memory (`memstore_...`).

- `memory_id: string`

  The ID of the memory to retrieve (`mem_...`).

#### Query parameters

- `view: optional BetaManagedAgentsMemoryView`

  Whether a `memory` or `memory_version` in the response includes its `content`. Defaults to `full` on retrieve operations and to `basic` on list, create, and update operations.

  With `full`, list operations return at most 20 items per page.

  - `"basic"`

    Return the object with `content` set to `null`. The `content_size_bytes` and `content_sha256` fields remain populated, so sync clients can diff without fetching content.

  - `"full"`

    Return the object with `content` populated. On list endpoints, `view=full` caps `limit` at 20.
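
A sync client could use `view=basic` to decide whether its cached copy is current without downloading the content. This is a sketch under stated assumptions: `is_cache_current` and its exit codes are hypothetical, and GNU `sha256sum` is assumed to be available.

```bash
# Hypothetical helper: is_cache_current STORE_ID MEMORY_ID CACHED_FILE
# Exit status (hypothetical convention): 0 = current, 1 = stale, 2 = request failed.
is_cache_current() {
  local body remote_sha local_sha
  # Retrieve defaults to view=full, so request basic explicitly to skip the content.
  body=$(curl -sS --fail \
      "https://api.anthropic.com/v1/memory_stores/$1/memories/$2?view=basic" \
      -H 'anthropic-version: 2026-10-21' \
      -H 'anthropic-beta: agent-memory-2026-07-22' \
      -H "Authorization: Bearer $ANTHROPIC_API_KEY") || return 2
  remote_sha=$(printf '%s\n' "$body" |
      sed -n 's/.*"content_sha256" *: *"\([0-9a-f]*\)".*/\1/p')
  local_sha=$(sha256sum < "$3" | cut -d ' ' -f 1)
  [ -n "$remote_sha" ] && [ "$remote_sha" = "$local_sha" ]
}
```

Fetch the memory again with `view=full` only when the check reports a stale copy.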

#### Headers

- `"anthropic-version": optional string`

  The version of the Claude API you want to use.

  See the [versioning documentation](https://platform.claude.com/docs/en/api/versioning?sdk=http) for details and the version history.

- `"anthropic-beta": optional array of AnthropicBeta`

  This endpoint is in beta: requests must send `agent-memory-2026-07-22` or `managed-agents-2026-04-01` in this header.

  - `string`

  - `"computer-use-2024-10-22"`

  - `"computer-use-2025-01-24"`

  - `"output-128k-2025-02-19"`

  - `"mcp-client-2025-04-04"`

  - `"mcp-client-2025-11-20"`

  - `"dev-full-thinking-2025-05-14"`

  - `"interleaved-thinking-2025-05-14"`

  - `"code-execution-2025-05-22"`

  - `"context-1m-2025-08-07"`

  - `"context-management-2025-06-27"`

  - `"model-context-window-exceeded-2025-08-26"`

  - `"fast-mode-2026-02-01"`

  - `"output-300k-2026-03-24"`

  - `"user-profiles-2026-03-24"`

  - `"user-profiles-2026-08-18"`

  - `"user-profiles-2026-09-04"`

  - `"advisor-tool-2026-03-01"`

  - `"managed-agents-2026-04-01"`

  - `"dreaming-2026-04-21"`

  - `"thinking-token-count-2026-05-13"`

  - `"server-side-fallback-2026-06-01"`

  - `"server-side-fallback-2026-07-01"`

  - `"fallback-credit-2026-06-01"`

  - `"fallback-credit-2026-07-01"`

  - `"agent-memory-2026-07-22"`

  - `"mid-conversation-tool-changes-2026-07-01"`

  - `"compact-2026-01-12"`

  - `"computer-use-2025-11-24"`

  - `"mcp-tunnels-2026-06-22"`

  - `"structured-outputs-2025-11-13"`

  - `"task-budgets-2026-03-13"`

  - `"thinking-display-updates-2026-08-18"`

  - `"mid-conversation-output-config-2026-07-01"`

  - `"thinking-binding-controls-2026-08-01"`

  - `"mid-conversation-system-clear-at-2026-08-21"`

  - `"compact-2026-09-04"`

  - `"inline-tools-2026-09-15"`

  - `"mcp-client-2026-09-15"`

  - `"ce-plugins-2026-09-01"`

  - `"spend-limit-reads-2026-09-26"`

  - `"telemetry-destinations-2026-08-11"`

  - `"webhooks-2026-10-07"`

  - `"admin-user-sign-out-2026-10-08"`

  - `"message-threads-2026-08-12"`

  - `"analytics-usage-cost-2026-08-24"`

  - `"experimental-claude-tag-2026-10-21"`

  - `"admin-ip-allowlist-2026-10-22"`

  - `"ce-claude-code-managed-settings-2026-10-06"`

  - `"ce-connectors-2026-09-16"`

  - `"ce-project-tags-2026-10-09"`

  - `"efs-2026-10-01"`

  - `"google-managed-data-controls-2026-09-01"`

  - `"mcp-client-2026-11-21"`

  - `"platform-efs-attestation-2026-11-05"`

  - `"resumption-2026-10-08"`

  - `"thinking-display-titles-2026-12-01"`

  - `"user-profiles-billing-2026-10-01"`

- `"anthropic-workspace-id": optional string`

  Optional header to select the Workspace for this request. The value is a Workspace ID (for example, `wrkspc_011CZkZaBF1tNoB5wlCeusgy`).

  Only needed for credentials that can act on more than one Workspace. A credential that belongs to a specific Workspace may omit it; if sent, it must match that Workspace.

#### Returns

- `BetaManagedAgentsMemory object`

  A text document at a path inside a memory store.

  `content` is `null` when the response uses `view=basic`. `content_size_bytes` and `content_sha256` are always set, so you can detect changes without fetching the content. To retrieve, update, or delete a memory, pass its ID, which stays the same when its path changes.

  See the [memory guide](https://platform.claude.com/docs/en/managed-agents/memory?sdk=http#view-and-edit-memories) to learn more about working with memories.

  - `type: "memory"`

  - `id: string`

    The unique ID of the memory (`mem_...`). It stays the same when the memory's path changes.

    To retrieve, update, or delete the memory, pass this ID.

  - `content_sha256: string`

    Lowercase hex SHA-256 digest of the UTF-8 `content` bytes (64 characters). The server applies no normalization, so clients can compute the same hash locally, either to check for staleness or to send as a `content_sha256` precondition on update. Always populated, regardless of `view`.

  - `content_size_bytes: number`

    The size of the memory's `content` in UTF-8 bytes. It is set regardless of `view`.

    format: int32

  - `created_at: string`

    When this memory was created, in RFC 3339 format.

    format: date-time

  - `memory_store_id: string`

    ID of the memory store this memory belongs to (a `memstore_...` value).

  - `memory_version_id: string`

    The ID of the memory version that holds the memory's current content (`memver_...`).

    Memory versions don't have a flag that marks the latest one. Compare their IDs with this field instead.

    See the [memory guide](https://platform.claude.com/docs/en/managed-agents/memory?sdk=http#audit-memory-changes) to learn more about memory versions.

  - `path: string`

    Hierarchical path of the memory within the store, e.g. `/projects/foo/notes.md`. Always starts with `/`. Paths are case-sensitive and unique within a store. Maximum 1,024 bytes.

  - `updated_at: string`

    When the memory was last changed, in RFC 3339 format.

    To find out who made the change, look at `created_by` on the memory version that `memory_version_id` references.

    format: date-time

  - `content: optional string or null`

    The memory's UTF-8 text content, or `null` when the response uses `view=basic`.

    The maximum size is 100 kB (102,400 bytes).
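
Finding out who last changed a memory takes two requests: one to read `memory_version_id`, and one to read `created_by` on that version. A minimal sketch, assuming `jq` is installed. The function name `memory_last_author` is hypothetical.

```bash
# Hypothetical helper: print the created_by object for a memory's current version.
memory_last_author() {
  local memory_id=$1 memory version_id version
  local base="https://api.anthropic.com/v1/memory_stores/$MEMORY_STORE_ID"
  local -a headers=(
    -H 'anthropic-version: 2026-10-21'
    -H 'anthropic-beta: agent-memory-2026-07-22'
    -H "Authorization: Bearer $ANTHROPIC_API_KEY"
  )

  # view=basic skips the content, which isn't needed here.
  memory=$(curl -fsS "$base/memories/$memory_id?view=basic" "${headers[@]}") || return 1
  version_id=$(jq -r '.memory_version_id' <<< "$memory")

  # The retrieved version includes created_by.
  version=$(curl -fsS "$base/memory_versions/$version_id?view=basic" "${headers[@]}") || return 1

  jq -c '.created_by' <<< "$version"
}
```

For example, run `memory_last_author "$MEMORY_ID"`.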

#### Example

```bash
curl https://api.anthropic.com/v1/memory_stores/$MEMORY_STORE_ID/memories/$MEMORY_ID \
    -H 'anthropic-version: 2026-10-21' \
    -H 'anthropic-beta: agent-memory-2026-07-22' \
    -H "Authorization: Bearer $ANTHROPIC_API_KEY"
```

##### Response (200)

```json
{
  "id": "id",
  "content_sha256": "content_sha256",
  "content_size_bytes": 0,
  "created_at": "2019-12-27T18:11:19.117Z",
  "memory_store_id": "memory_store_id",
  "memory_version_id": "memory_version_id",
  "path": "path",
  "type": "memory",
  "updated_at": "2019-12-27T18:11:19.117Z",
  "content": "content"
}
```
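
#### Example (detect changes without fetching content)

Because the server hashes the raw UTF-8 bytes, a client can compare a local file with the stored memory using only `view=basic`. A minimal sketch, assuming `jq` and GNU `sha256sum` are available (on macOS, `shasum -a 256` should work in its place). The function name `memory_sync_status` is hypothetical.

```bash
# Hypothetical helper: print "current" or "stale" for a local copy of a memory.
memory_sync_status() {
  local file=$1 local_hash remote_hash response

  # sha256sum prints the digest followed by the input name; keep only the digest.
  local_hash=$(sha256sum < "$file" | cut -d ' ' -f 1)

  # With view=basic, content is null but content_sha256 is still set.
  response=$(curl -fsS \
    "https://api.anthropic.com/v1/memory_stores/$MEMORY_STORE_ID/memories/$MEMORY_ID?view=basic" \
    -H 'anthropic-version: 2026-10-21' \
    -H 'anthropic-beta: agent-memory-2026-07-22' \
    -H "Authorization: Bearer $ANTHROPIC_API_KEY") || return 1
  remote_hash=$(jq -r '.content_sha256' <<< "$response")

  if [ "$local_hash" = "$remote_hash" ]; then
    echo current
  else
    echo stale
  fi
}
```

Any byte-level difference, such as a trailing newline added by an editor, produces a different hash and reports `stale`.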

#### Example (Claude Platform on AWS)

```bash
curl https://aws-external-anthropic.$AWS_REGION.api.aws/v1/memory_stores/$MEMORY_STORE_ID/memories/$MEMORY_ID \
    -H 'anthropic-version: 2026-10-21' \
    -H 'anthropic-beta: agent-memory-2026-07-22' \
    --aws-sigv4 "aws:amz:$AWS_REGION:aws-external-anthropic" \
    --user "$AWS_ACCESS_KEY_ID:$AWS_SECRET_ACCESS_KEY" \
    -H "x-amz-security-token: $AWS_SESSION_TOKEN" \
    -H "anthropic-workspace-id: $ANTHROPIC_AWS_WORKSPACE_ID"
```

#### Example (Google Cloud, Anthropic managed)

```bash
curl https://claude.googleapis.com/v1/projects/$ANTHROPIC_GOOGLE_CLOUD_PROJECT/locations/global/workspaces/$ANTHROPIC_GOOGLE_CLOUD_WORKSPACE_ID/invoke/v1/memory_stores/$MEMORY_STORE_ID/memories/$MEMORY_ID \
    -H 'anthropic-version: 2026-10-21' \
    -H 'anthropic-beta: agent-memory-2026-07-22' \
    -H "Authorization: Bearer $(gcloud auth application-default print-access-token)"
```

### Update a Memory

**POST** `/v1/memory_stores/{memory_store_id}/memories/{memory_id}`

Update a memory's content, path, or both.

#### Path parameters

- `memory_store_id: string`

  The ID of the memory store that holds the memory (`memstore_...`).

- `memory_id: string`

  The ID of the memory to update (`mem_...`).

#### Query parameters

- `view: optional BetaManagedAgentsMemoryView`

  Whether a `memory` or `memory_version` in the response includes its `content`. Defaults to `full` on retrieve operations and to `basic` on list, create, and update operations.

  With `full`, list operations return at most 20 items per page.

  - `"basic"`

    Return the object with `content` set to `null`. The `content_size_bytes` and `content_sha256` fields remain populated, so sync clients can diff without fetching content.

  - `"full"`

    Return the object with `content` populated. On list endpoints, `view=full` caps `limit` at 20.

#### Headers

- `"anthropic-version": optional string`

  The version of the Claude API you want to use.

  Read more about versioning and our version history [here](https://platform.claude.com/docs/en/api/versioning?sdk=http).

- `"anthropic-beta": optional array of AnthropicBeta`

  This endpoint is in beta: requests must send `agent-memory-2026-07-22` or `managed-agents-2026-04-01` in this header.

  - `string`

  - `"computer-use-2024-10-22"`

  - `"computer-use-2025-01-24"`

  - `"output-128k-2025-02-19"`

  - `"mcp-client-2025-04-04"`

  - `"mcp-client-2025-11-20"`

  - `"dev-full-thinking-2025-05-14"`

  - `"interleaved-thinking-2025-05-14"`

  - `"code-execution-2025-05-22"`

  - `"context-1m-2025-08-07"`

  - `"context-management-2025-06-27"`

  - `"model-context-window-exceeded-2025-08-26"`

  - `"fast-mode-2026-02-01"`

  - `"output-300k-2026-03-24"`

  - `"user-profiles-2026-03-24"`

  - `"user-profiles-2026-08-18"`

  - `"user-profiles-2026-09-04"`

  - `"advisor-tool-2026-03-01"`

  - `"managed-agents-2026-04-01"`

  - `"dreaming-2026-04-21"`

  - `"thinking-token-count-2026-05-13"`

  - `"server-side-fallback-2026-06-01"`

  - `"server-side-fallback-2026-07-01"`

  - `"fallback-credit-2026-06-01"`

  - `"fallback-credit-2026-07-01"`

  - `"agent-memory-2026-07-22"`

  - `"mid-conversation-tool-changes-2026-07-01"`

  - `"compact-2026-01-12"`

  - `"computer-use-2025-11-24"`

  - `"mcp-tunnels-2026-06-22"`

  - `"structured-outputs-2025-11-13"`

  - `"task-budgets-2026-03-13"`

  - `"thinking-display-updates-2026-08-18"`

  - `"mid-conversation-output-config-2026-07-01"`

  - `"thinking-binding-controls-2026-08-01"`

  - `"mid-conversation-system-clear-at-2026-08-21"`

  - `"compact-2026-09-04"`

  - `"inline-tools-2026-09-15"`

  - `"mcp-client-2026-09-15"`

  - `"ce-plugins-2026-09-01"`

  - `"spend-limit-reads-2026-09-26"`

  - `"telemetry-destinations-2026-08-11"`

  - `"webhooks-2026-10-07"`

  - `"admin-user-sign-out-2026-10-08"`

  - `"message-threads-2026-08-12"`

  - `"analytics-usage-cost-2026-08-24"`

  - `"experimental-claude-tag-2026-10-21"`

  - `"admin-ip-allowlist-2026-10-22"`

  - `"ce-claude-code-managed-settings-2026-10-06"`

  - `"ce-connectors-2026-09-16"`

  - `"ce-project-tags-2026-10-09"`

  - `"efs-2026-10-01"`

  - `"google-managed-data-controls-2026-09-01"`

  - `"mcp-client-2026-11-21"`

  - `"platform-efs-attestation-2026-11-05"`

  - `"resumption-2026-10-08"`

  - `"thinking-display-titles-2026-12-01"`

  - `"user-profiles-billing-2026-10-01"`

- `"anthropic-workspace-id": optional string`

  Optional header to select the Workspace for this request. The value is a Workspace ID (for example, `wrkspc_011CZkZaBF1tNoB5wlCeusgy`).

  Only needed for credentials that can act on more than one Workspace. A credential that belongs to a specific Workspace may omit it; if sent, it must match that Workspace.

#### Body parameters

- `content: optional string or null`

  New UTF-8 text content for the memory. Maximum 100 kB (102,400 bytes). Omit to leave the content unchanged (e.g., for a rename-only update).

- `path: optional string or null`

  The new path of the memory, which renames it. Omit it to keep the current path.

  The memory keeps its `id`. A path starts with `/` and has 1 to 20 segments. A segment can't be empty and can't be `.` or `..`. A path can't contain control characters, format characters, or the line and paragraph separators U+2028 and U+2029. It must be in Unicode Normalization Form C and at most 1,024 bytes long. Paths are case-sensitive.

  minLength: 2, maxLength: 1024, pattern: ^(/[^/ ]+)+$

- `precondition: optional BetaManagedAgentsPrecondition`

  The condition that the memory must meet for the update to apply. Omit it to update unconditionally.

  If the condition fails, the request fails with HTTP status 409.

  - `type: "content_sha256"`

  - `content_sha256: optional string`

    Expected `content_sha256` of the stored memory (64 lowercase hexadecimal characters). Typically the `content_sha256` returned by a prior read or list call. Because the server applies no content normalization, clients can also compute this locally as the SHA-256 of the UTF-8 content bytes.

    pattern: ^[a-f0-9]{64}$
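
Most of the `path` rules can be checked before sending a request. A partial sketch, assuming Bash: it applies the documented pattern (which, as written, also excludes spaces), the byte limit, the segment rules, and a control-character check. It doesn't check Unicode normalization, format characters, or U+2028 and U+2029, so the server may still reject a path that passes. The function name `valid_memory_path` is hypothetical.

```bash
# Hypothetical helper: exit 0 if the path passes the local checks, 1 otherwise.
valid_memory_path() {
  local path=$1 pattern='^(/[^/ ]+)+$' bytes segment
  local -a segments

  # Leading slash, at least one segment, no empty segments, no spaces.
  [[ $path =~ $pattern ]] || return 1

  # No control characters (as classified by the current locale).
  [[ $path != *[[:cntrl:]]* ]] || return 1

  # The limit is in bytes, not characters.
  bytes=$(printf '%s' "$path" | wc -c)
  (( bytes <= 1024 )) || return 1

  # At most 20 segments, none of them "." or "..".
  IFS=/ read -ra segments <<< "${path#/}"
  (( ${#segments[@]} <= 20 )) || return 1
  for segment in "${segments[@]}"; do
    [[ $segment != . && $segment != .. ]] || return 1
  done
  return 0
}
```

For example, `valid_memory_path /projects/foo/notes.md` succeeds and `valid_memory_path /projects/../notes.md` fails.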

#### Returns

- `BetaManagedAgentsMemory object`

  A text document at a path inside a memory store.

  `content` is `null` when the response uses `view=basic`. `content_size_bytes` and `content_sha256` are always set, so you can detect changes without fetching the content. To retrieve, update, or delete a memory, pass its ID, which stays the same when its path changes.

  See the [memory guide](https://platform.claude.com/docs/en/managed-agents/memory?sdk=http#view-and-edit-memories) to learn more about working with memories.

  - `type: "memory"`

  - `id: string`

    The unique ID of the memory (`mem_...`). It stays the same when the memory's path changes.

    To retrieve, update, or delete the memory, pass this ID.

  - `content_sha256: string`

    Lowercase hex SHA-256 digest of the UTF-8 `content` bytes (64 characters). The server applies no normalization, so clients can compute the same hash locally, either to check for staleness or to send as a `content_sha256` precondition on update. Always populated, regardless of `view`.

  - `content_size_bytes: number`

    The size of the memory's `content` in UTF-8 bytes. It is set regardless of `view`.

    format: int32

  - `created_at: string`

    When this memory was created, in RFC 3339 format.

    format: date-time

  - `memory_store_id: string`

    ID of the memory store this memory belongs to (a `memstore_...` value).

  - `memory_version_id: string`

    The ID of the memory version that holds the memory's current content (`memver_...`).

    Memory versions don't have a flag that marks the latest one. Compare their IDs with this field instead.

    See the [memory guide](https://platform.claude.com/docs/en/managed-agents/memory?sdk=http#audit-memory-changes) to learn more about memory versions.

  - `path: string`

    Hierarchical path of the memory within the store, e.g. `/projects/foo/notes.md`. Always starts with `/`. Paths are case-sensitive and unique within a store. Maximum 1,024 bytes.

  - `updated_at: string`

    When the memory was last changed, in RFC 3339 format.

    To find out who made the change, look at `created_by` on the memory version that `memory_version_id` references.

    format: date-time

  - `content: optional string or null`

    The memory's UTF-8 text content, or `null` when the response uses `view=basic`.

    The maximum size is 100 kB (102,400 bytes).

#### Example

```bash
curl https://api.anthropic.com/v1/memory_stores/$MEMORY_STORE_ID/memories/$MEMORY_ID \
    -H 'Content-Type: application/json' \
    -H 'anthropic-version: 2026-10-21' \
    -H 'anthropic-beta: agent-memory-2026-07-22' \
    -H "Authorization: Bearer $ANTHROPIC_API_KEY" \
    -d '{}'
```

##### Response (200)

```json
{
  "id": "id",
  "content_sha256": "content_sha256",
  "content_size_bytes": 0,
  "created_at": "2019-12-27T18:11:19.117Z",
  "memory_store_id": "memory_store_id",
  "memory_version_id": "memory_version_id",
  "path": "path",
  "type": "memory",
  "updated_at": "2019-12-27T18:11:19.117Z",
  "content": "content"
}
```
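
#### Example (update with a precondition)

A `content_sha256` precondition lets a client avoid overwriting a change made since its last read. A minimal sketch, assuming `jq` is installed and that a 409 on this content-only request means the precondition failed. The function name `update_memory_if_unchanged` is hypothetical.

```bash
# Hypothetical helper: replace the content only if the stored hash still matches.
update_memory_if_unchanged() {
  local file=$1 expected_hash=$2 status

  # -R -s reads the file as one raw string, so jq handles the JSON escaping.
  # The body goes through stdin to stay clear of command-line length limits.
  status=$(jq -Rs --arg hash "$expected_hash" \
      '{content: ., precondition: {type: "content_sha256", content_sha256: $hash}}' "$file" |
    curl -sS -o /dev/null -w '%{http_code}' \
      "https://api.anthropic.com/v1/memory_stores/$MEMORY_STORE_ID/memories/$MEMORY_ID" \
      -H 'Content-Type: application/json' \
      -H 'anthropic-version: 2026-10-21' \
      -H 'anthropic-beta: agent-memory-2026-07-22' \
      -H "Authorization: Bearer $ANTHROPIC_API_KEY" \
      --data-binary @-)

  case $status in
    200) echo updated ;;
    # Assumption: 409 here means the stored hash no longer matches.
    409) echo conflict; return 1 ;;
    *) echo "unexpected HTTP status $status" >&2; return 2 ;;
  esac
}
```

On `conflict`, one option is to retrieve the memory again, merge the changes, and retry with the new `content_sha256`.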

#### Example (Claude Platform on AWS)

```bash
curl https://aws-external-anthropic.$AWS_REGION.api.aws/v1/memory_stores/$MEMORY_STORE_ID/memories/$MEMORY_ID \
    -H 'Content-Type: application/json' \
    -H 'anthropic-version: 2026-10-21' \
    -H 'anthropic-beta: agent-memory-2026-07-22' \
    --aws-sigv4 "aws:amz:$AWS_REGION:aws-external-anthropic" \
    --user "$AWS_ACCESS_KEY_ID:$AWS_SECRET_ACCESS_KEY" \
    -H "x-amz-security-token: $AWS_SESSION_TOKEN" \
    -H "anthropic-workspace-id: $ANTHROPIC_AWS_WORKSPACE_ID" \
    -d '{}'
```

#### Example (Google Cloud, Anthropic managed)

```bash
curl https://claude.googleapis.com/v1/projects/$ANTHROPIC_GOOGLE_CLOUD_PROJECT/locations/global/workspaces/$ANTHROPIC_GOOGLE_CLOUD_WORKSPACE_ID/invoke/v1/memory_stores/$MEMORY_STORE_ID/memories/$MEMORY_ID \
    -H 'Content-Type: application/json' \
    -H 'anthropic-version: 2026-10-21' \
    -H 'anthropic-beta: agent-memory-2026-07-22' \
    -H "Authorization: Bearer $(gcloud auth application-default print-access-token)" \
    -d '{}'
```
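
#### Example (rename only)

Sending `path` without `content` renames the memory and leaves its content and `id` unchanged. A minimal sketch against the Claude API endpoint, assuming `jq` is installed. The function name `rename_memory` is hypothetical.

```bash
# Hypothetical helper: move a memory to a new path and print the response.
rename_memory() {
  local new_path=$1

  # Only path is sent, so the stored content is left as is.
  jq -n --arg path "$new_path" '{path: $path}' |
    curl -fsS \
      "https://api.anthropic.com/v1/memory_stores/$MEMORY_STORE_ID/memories/$MEMORY_ID" \
      -H 'Content-Type: application/json' \
      -H 'anthropic-version: 2026-10-21' \
      -H 'anthropic-beta: agent-memory-2026-07-22' \
      -H "Authorization: Bearer $ANTHROPIC_API_KEY" \
      --data-binary @-
}
```

For example, run `rename_memory /projects/foo/notes.md`.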

### Delete a Memory

**DELETE** `/v1/memory_stores/{memory_store_id}/memories/{memory_id}`

Delete a memory from a memory store.

#### Path parameters

- `memory_store_id: string`

  The ID of the memory store that holds the memory (`memstore_...`).

- `memory_id: string`

  The ID of the memory to delete (`mem_...`).

#### Query parameters

- `expected_content_sha256: optional string`

  Delete the memory only if its current `content_sha256` equals this value, given as 64 lowercase hexadecimal characters. Omit it to delete unconditionally.

  If the hashes differ, the request fails with HTTP status 409 and nothing is deleted.

#### Headers

- `"anthropic-version": optional string`

  The version of the Claude API you want to use.

  Read more about versioning and our version history [here](https://platform.claude.com/docs/en/api/versioning?sdk=http).

- `"anthropic-beta": optional array of AnthropicBeta`

  This endpoint is in beta: requests must send `agent-memory-2026-07-22` or `managed-agents-2026-04-01` in this header.

  - `string`

  - `"computer-use-2024-10-22"`

  - `"computer-use-2025-01-24"`

  - `"output-128k-2025-02-19"`

  - `"mcp-client-2025-04-04"`

  - `"mcp-client-2025-11-20"`

  - `"dev-full-thinking-2025-05-14"`

  - `"interleaved-thinking-2025-05-14"`

  - `"code-execution-2025-05-22"`

  - `"context-1m-2025-08-07"`

  - `"context-management-2025-06-27"`

  - `"model-context-window-exceeded-2025-08-26"`

  - `"fast-mode-2026-02-01"`

  - `"output-300k-2026-03-24"`

  - `"user-profiles-2026-03-24"`

  - `"user-profiles-2026-08-18"`

  - `"user-profiles-2026-09-04"`

  - `"advisor-tool-2026-03-01"`

  - `"managed-agents-2026-04-01"`

  - `"dreaming-2026-04-21"`

  - `"thinking-token-count-2026-05-13"`

  - `"server-side-fallback-2026-06-01"`

  - `"server-side-fallback-2026-07-01"`

  - `"fallback-credit-2026-06-01"`

  - `"fallback-credit-2026-07-01"`

  - `"agent-memory-2026-07-22"`

  - `"mid-conversation-tool-changes-2026-07-01"`

  - `"compact-2026-01-12"`

  - `"computer-use-2025-11-24"`

  - `"mcp-tunnels-2026-06-22"`

  - `"structured-outputs-2025-11-13"`

  - `"task-budgets-2026-03-13"`

  - `"thinking-display-updates-2026-08-18"`

  - `"mid-conversation-output-config-2026-07-01"`

  - `"thinking-binding-controls-2026-08-01"`

  - `"mid-conversation-system-clear-at-2026-08-21"`

  - `"compact-2026-09-04"`

  - `"inline-tools-2026-09-15"`

  - `"mcp-client-2026-09-15"`

  - `"ce-plugins-2026-09-01"`

  - `"spend-limit-reads-2026-09-26"`

  - `"telemetry-destinations-2026-08-11"`

  - `"webhooks-2026-10-07"`

  - `"admin-user-sign-out-2026-10-08"`

  - `"message-threads-2026-08-12"`

  - `"analytics-usage-cost-2026-08-24"`

  - `"experimental-claude-tag-2026-10-21"`

  - `"admin-ip-allowlist-2026-10-22"`

  - `"ce-claude-code-managed-settings-2026-10-06"`

  - `"ce-connectors-2026-09-16"`

  - `"ce-project-tags-2026-10-09"`

  - `"efs-2026-10-01"`

  - `"google-managed-data-controls-2026-09-01"`

  - `"mcp-client-2026-11-21"`

  - `"platform-efs-attestation-2026-11-05"`

  - `"resumption-2026-10-08"`

  - `"thinking-display-titles-2026-12-01"`

  - `"user-profiles-billing-2026-10-01"`

- `"anthropic-workspace-id": optional string`

  Optional header to select the Workspace for this request. The value is a Workspace ID (for example, `wrkspc_011CZkZaBF1tNoB5wlCeusgy`).

  Only needed for credentials that can act on more than one Workspace. A credential that belongs to a specific Workspace may omit it; if sent, it must match that Workspace.

#### Returns

- `BetaManagedAgentsDeletedMemory object`

  The confirmation that [Delete a Memory](https://platform.claude.com/docs/en/api/beta/memory_stores/memories/delete?sdk=http) returns.

  Deleting a memory doesn't delete its versions. [List Memory Versions](https://platform.claude.com/docs/en/api/beta/memory_stores/memory_versions/list?sdk=http) returns them while they are retained: each version is kept for at least the version retention period after it was written, unless the store itself is deleted.

  See the [memory guide](https://platform.claude.com/docs/en/managed-agents/memory?sdk=http#audit-memory-changes) to learn more about how long versions are kept.

  - `type: "memory_deleted"`

  - `memory_id: string`

    ID of the deleted memory (a `mem_...` value).

  - `id: string`

    **Deprecated**: Use `memory_id` instead.

    ID of the deleted memory (a `mem_...` value).

#### Example

```bash
curl https://api.anthropic.com/v1/memory_stores/$MEMORY_STORE_ID/memories/$MEMORY_ID \
    -X DELETE \
    -H 'anthropic-version: 2026-10-21' \
    -H 'anthropic-beta: agent-memory-2026-07-22' \
    -H "Authorization: Bearer $ANTHROPIC_API_KEY"
```

##### Response (200)

```json
{
  "id": "id",
  "memory_id": "memory_id",
  "type": "memory_deleted"
}
```
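
#### Example (delete only if unchanged)

Passing `expected_content_sha256` keeps a client from deleting a memory that changed after it was last read. A minimal sketch that separates the 409 case from other failures. The function name `delete_memory_if_unchanged` is hypothetical.

```bash
# Hypothetical helper: delete the memory only if its stored hash still matches.
delete_memory_if_unchanged() {
  local expected_hash=$1 status
  local url="https://api.anthropic.com/v1/memory_stores/$MEMORY_STORE_ID/memories/$MEMORY_ID"

  # The hash is plain hex, so it needs no URL encoding.
  status=$(curl -sS -o /dev/null -w '%{http_code}' \
    "$url?expected_content_sha256=$expected_hash" \
    -X DELETE \
    -H 'anthropic-version: 2026-10-21' \
    -H 'anthropic-beta: agent-memory-2026-07-22' \
    -H "Authorization: Bearer $ANTHROPIC_API_KEY")

  case $status in
    200) echo deleted ;;
    # The hashes differ, so nothing was deleted.
    409) echo conflict; return 1 ;;
    *) echo "unexpected HTTP status $status" >&2; return 2 ;;
  esac
}
```

Pass the `content_sha256` returned by an earlier retrieve or list call.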

#### Example (Claude Platform on AWS)

```bash
curl https://aws-external-anthropic.$AWS_REGION.api.aws/v1/memory_stores/$MEMORY_STORE_ID/memories/$MEMORY_ID \
    -X DELETE \
    -H 'anthropic-version: 2026-10-21' \
    -H 'anthropic-beta: agent-memory-2026-07-22' \
    --aws-sigv4 "aws:amz:$AWS_REGION:aws-external-anthropic" \
    --user "$AWS_ACCESS_KEY_ID:$AWS_SECRET_ACCESS_KEY" \
    -H "x-amz-security-token: $AWS_SESSION_TOKEN" \
    -H "anthropic-workspace-id: $ANTHROPIC_AWS_WORKSPACE_ID"
```

#### Example (Google Cloud, Anthropic managed)

```bash
curl https://claude.googleapis.com/v1/projects/$ANTHROPIC_GOOGLE_CLOUD_PROJECT/locations/global/workspaces/$ANTHROPIC_GOOGLE_CLOUD_WORKSPACE_ID/invoke/v1/memory_stores/$MEMORY_STORE_ID/memories/$MEMORY_ID \
    -X DELETE \
    -H 'anthropic-version: 2026-10-21' \
    -H 'anthropic-beta: agent-memory-2026-07-22' \
    -H "Authorization: Bearer $(gcloud auth application-default print-access-token)"
```

## Memory Stores › Memory Versions

### List Memory Versions

**GET** `/v1/memory_stores/{memory_store_id}/memory_versions`

List the memory versions in a memory store, newest first.

#### Path parameters

- `memory_store_id: string`

  The ID of the memory store whose version history you want to list (`memstore_...`).

#### Query parameters

- `api_key_id: optional string`

  Return only versions written with the API key that has this ID.

- `"created_at[gte]": optional string`

  Return only versions created at or after this time.

  format: date-time

- `"created_at[lte]": optional string`

  Return only versions created at or before this time.

  format: date-time

- `limit: optional number`

  The maximum number of versions to return per page, from 1 to 100. Defaults to 20.

  With `view=full`, a page holds at most 20 versions.

  format: int32, maximum: 100

- `memory_id: optional string`

  Return only versions of the memory with this ID (`mem_...`).

  The filter still works after the memory is deleted. While that memory's versions are retained, the results include the version whose `operation` is `deleted`.

- `operation: optional BetaManagedAgentsMemoryVersionOperation`

  Return only versions that record this kind of change.

  - `"created"`

    The memory was created. This is the first version in any memory's lineage.

  - `"modified"`

    The memory's `content`, `path`, or both were changed via update. Writes the agent makes through the filesystem mount also appear as `modified`.

  - `"deleted"`

    The memory was deleted. The `content`, `content_size_bytes`, and `content_sha256` fields are `null` on this version. The preceding version, while it is retained, records the deleted content's size and hash.

- `page: optional string`

  The `next_page` value from a previous response, to get the next page. Omit it to get the first page.

- `service_account_id: optional string`

  Return only versions written by the service account with this ID (`svac_...`).

- `session_id: optional string`

  Return only versions written by the session with this ID.

- `view: optional BetaManagedAgentsMemoryView`

  Whether a `memory` or `memory_version` in the response includes its `content`. Defaults to `full` on retrieve operations and to `basic` on list, create, and update operations.

  With `full`, list operations return at most 20 items per page.

  - `"basic"`

    Return the object with `content` set to `null`. The `content_size_bytes` and `content_sha256` fields remain populated (except on deleted or redacted versions), so sync clients can diff without fetching content.

  - `"full"`

    Return the object with `content` populated. On list endpoints, `view=full` caps `limit` at 20.
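
The filters are sent as query parameters. A minimal sketch that asks for deletions within a time window, assuming filters can be combined in one request and that the server accepts percent-encoded brackets in parameter names. The function name `list_deletions_between` is hypothetical.

```bash
# Hypothetical helper: print the first page of deleted versions in [since, until].
list_deletions_between() {
  local since=$1 until=$2

  # -G sends the data as a query string. --data-urlencode encodes only the
  # value, so the brackets in the names are written as %5B and %5D.
  # Assumption: the filters below are applied together.
  curl -fsS -G \
    "https://api.anthropic.com/v1/memory_stores/$MEMORY_STORE_ID/memory_versions" \
    --data-urlencode 'operation=deleted' \
    --data-urlencode "created_at%5Bgte%5D=$since" \
    --data-urlencode "created_at%5Blte%5D=$until" \
    -H 'anthropic-version: 2026-10-21' \
    -H 'anthropic-beta: agent-memory-2026-07-22' \
    -H "Authorization: Bearer $ANTHROPIC_API_KEY"
}
```

For example, run `list_deletions_between 2026-03-01T00:00:00Z 2026-03-31T23:59:59Z`.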

#### Headers

- `"anthropic-version": optional string`

  The version of the Claude API you want to use.

  Read more about versioning and our version history [here](https://platform.claude.com/docs/en/api/versioning?sdk=http).

- `"anthropic-beta": optional array of AnthropicBeta`

  This endpoint is in beta: requests must send `agent-memory-2026-07-22` or `managed-agents-2026-04-01` in this header.

  - `string`

  - `"computer-use-2024-10-22"`

  - `"computer-use-2025-01-24"`

  - `"output-128k-2025-02-19"`

  - `"mcp-client-2025-04-04"`

  - `"mcp-client-2025-11-20"`

  - `"dev-full-thinking-2025-05-14"`

  - `"interleaved-thinking-2025-05-14"`

  - `"code-execution-2025-05-22"`

  - `"context-1m-2025-08-07"`

  - `"context-management-2025-06-27"`

  - `"model-context-window-exceeded-2025-08-26"`

  - `"fast-mode-2026-02-01"`

  - `"output-300k-2026-03-24"`

  - `"user-profiles-2026-03-24"`

  - `"user-profiles-2026-08-18"`

  - `"user-profiles-2026-09-04"`

  - `"advisor-tool-2026-03-01"`

  - `"managed-agents-2026-04-01"`

  - `"dreaming-2026-04-21"`

  - `"thinking-token-count-2026-05-13"`

  - `"server-side-fallback-2026-06-01"`

  - `"server-side-fallback-2026-07-01"`

  - `"fallback-credit-2026-06-01"`

  - `"fallback-credit-2026-07-01"`

  - `"agent-memory-2026-07-22"`

  - `"mid-conversation-tool-changes-2026-07-01"`

  - `"compact-2026-01-12"`

  - `"computer-use-2025-11-24"`

  - `"mcp-tunnels-2026-06-22"`

  - `"structured-outputs-2025-11-13"`

  - `"task-budgets-2026-03-13"`

  - `"thinking-display-updates-2026-08-18"`

  - `"mid-conversation-output-config-2026-07-01"`

  - `"thinking-binding-controls-2026-08-01"`

  - `"mid-conversation-system-clear-at-2026-08-21"`

  - `"compact-2026-09-04"`

  - `"inline-tools-2026-09-15"`

  - `"mcp-client-2026-09-15"`

  - `"ce-plugins-2026-09-01"`

  - `"spend-limit-reads-2026-09-26"`

  - `"telemetry-destinations-2026-08-11"`

  - `"webhooks-2026-10-07"`

  - `"admin-user-sign-out-2026-10-08"`

  - `"message-threads-2026-08-12"`

  - `"analytics-usage-cost-2026-08-24"`

  - `"experimental-claude-tag-2026-10-21"`

  - `"admin-ip-allowlist-2026-10-22"`

  - `"ce-claude-code-managed-settings-2026-10-06"`

  - `"ce-connectors-2026-09-16"`

  - `"ce-project-tags-2026-10-09"`

  - `"efs-2026-10-01"`

  - `"google-managed-data-controls-2026-09-01"`

  - `"mcp-client-2026-11-21"`

  - `"platform-efs-attestation-2026-11-05"`

  - `"resumption-2026-10-08"`

  - `"thinking-display-titles-2026-12-01"`

  - `"user-profiles-billing-2026-10-01"`

- `"anthropic-workspace-id": optional string`

  Optional header to select the Workspace for this request. The value is a Workspace ID (for example, `wrkspc_011CZkZaBF1tNoB5wlCeusgy`).

  Only needed for credentials that can act on more than one Workspace. A credential that belongs to a specific Workspace may omit it; if sent, it must match that Workspace.

#### Returns

- `data: optional array of BetaManagedAgentsMemoryVersion`

  One page of `memory_version` objects, ordered by `created_at` descending (newest first), with `id` as the tiebreaker.

  - `type: "memory_version"`

  - `id: string`

    Unique identifier for this version (a `memver_...` value).

  - `created_at: string`

    When this version was written, in RFC 3339 format.

    format: date-time

  - `memory_id: string`

    The ID of the memory that this version belongs to (`mem_...`).

    The ID stays valid after the memory is deleted. Pass it as `memory_id` to [List Memory Versions](https://platform.claude.com/docs/en/api/beta/memory_stores/memory_versions/list?sdk=http) to get the memory's retained versions, including its `deleted` version.

  - `memory_store_id: string`

    ID of the memory store this version belongs to (a `memstore_...` value).

  - `operation: BetaManagedAgentsMemoryVersionOperation`

    The kind of mutation this version records: `created`, `modified`, or `deleted`.

    - `"created"`

      The memory was created. This is the first version in any memory's lineage.

    - `"modified"`

      The memory's `content`, `path`, or both were changed via update. Writes the agent makes through the filesystem mount also appear as `modified`.

    - `"deleted"`

      The memory was deleted. The `content`, `content_size_bytes`, and `content_sha256` fields are `null` on this version. The preceding version, while it is retained, records the deleted content's size and hash.

  - `content: optional string or null`

    The memory's UTF-8 text content as of this version. `null` when `view=basic`, when `operation` is `deleted`, or when `redacted_at` is set.

  - `content_sha256: optional string or null`

    Lowercase hex SHA-256 digest of `content` as of this version (64 characters). `null` when `redacted_at` is set or `operation` is `deleted`. Populated regardless of `view` otherwise.

  - `content_size_bytes: optional number or null`

    Size of `content` in bytes as of this version. `null` when `redacted_at` is set or `operation` is `deleted`. Populated regardless of `view` otherwise.

    format: int32

  - `created_by: optional BetaManagedAgentsActor`

    Who made this change to the memory, or `null` if the author wasn't recorded.

    Redacting the version doesn't change this field. A `session_actor` here is an agent that wrote through the store's mounted filesystem at `/mnt/memory/`. The version doesn't record the API key that created that session, so `created_by` identifies who made the change, not who is ultimately responsible for it.

    You can [retrieve the session](https://platform.claude.com/docs/en/api/beta/sessions/retrieve?sdk=http) to learn more about where the change came from.

    - `BetaManagedAgentsSessionActor object`

      An agent acting during a session, for example through the session's mounted filesystem. It names the session itself, not the user or API key that started the session.

      - `type: "session_actor"`

      - `session_id: string`

        ID of the session (a `sesn_...` value). Look up the session via [Retrieve a session](https://platform.claude.com/docs/en/api/beta/sessions/retrieve?sdk=http) for further provenance.

        minLength: 1

    - `BetaManagedAgentsAPIActor object`

      A direct caller of the public API, identified by the API key that authenticated the request.

      - `type: "api_actor"`

      - `api_key_id: string`

        ID of the API key (an `apikey_...` value). This identifies the key, not the secret.

        minLength: 1

    - `BetaManagedAgentsUserActor object`

      A human user, for example acting through the Anthropic Console.

      - `type: "user_actor"`

      - `user_id: string`

        ID of the user (a `user_...` value).

        minLength: 1

    - `BetaManagedAgentsServiceAccountActor object`

      A workload authenticated as a service account, for example via Workload Identity Federation.

      - `type: "service_account_actor"`

      - `service_account_id: string`

        ID of the service account (a `svac_...` value).

        minLength: 1

  - `path: optional string or null`

    The memory's path at the time of this write. `null` if and only if `redacted_at` is set.

  - `redacted_at: optional string or null`

    When the version was redacted, in RFC 3339 format, or `null` if it hasn't been.

    When set, `content`, `path`, `content_size_bytes`, and `content_sha256` are `null`.

    See the [memory guide](https://platform.claude.com/docs/en/managed-agents/memory?sdk=http#redact-a-version) to learn more about redaction.

    format: date-time

  - `redacted_by: optional BetaManagedAgentsActor`

    Who redacted this version, or `null` if it has not been redacted. In practice always an `api_actor`, `user_actor`, or `service_account_actor` (agents do not have a redact capability).

- `next_page: optional string or null`

  The value to pass as `page` to get the next page, or `null` if there are no more results.
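
Each actor type stores its ID in a different field, so an audit report has to pick the right one. A minimal sketch, assuming `jq` is installed and that only the four actor types listed here appear. The function name `summarize_versions` and the output layout are hypothetical.

```bash
# Hypothetical helper: read a list response on stdin and print one
# tab-separated line per version: version ID, operation, and author.
summarize_versions() {
  # Assumption: each actor has exactly one of the four ID fields.
  jq -r '
    .data[]?
    | [ .id,
        .operation,
        ( .created_by
          | if . == null then "unknown"
            else "\(.type):\(.session_id // .api_key_id // .user_id // .service_account_id)"
            end )
      ]
    | @tsv'
}
```

Pipe a List Memory Versions response into `summarize_versions`.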

#### Example

```bash
curl https://api.anthropic.com/v1/memory_stores/$MEMORY_STORE_ID/memory_versions \
    -H 'anthropic-version: 2026-10-21' \
    -H 'anthropic-beta: agent-memory-2026-07-22' \
    -H "Authorization: Bearer $ANTHROPIC_API_KEY"
```

##### Response (200)

```json
{
  "data": [
    {
      "id": "memver_011CZkZBJq5dWxk9fVLNcPht",
      "created_at": "2026-03-15T10:00:00Z",
      "memory_id": "mem_011CZkZ9X2dpNyB6YbtxvB6e",
      "memory_store_id": "memstore_01Wf3kQ8tZxB2mVr7HcJ4aNd",
      "operation": "created",
      "type": "memory_version",
      "content": null,
      "content_sha256": "ba7936d94c84d948a2232088f78228f175df6a8353b2d5bc9228eee5794a0024",
      "content_size_bytes": 28,
      "created_by": {
        "session_id": "sesn_011CZkZAtmR3yMPDzynEDxu7",
        "type": "session_actor"
      },
      "path": "/preferences/formatting.md",
      "redacted_at": null,
      "redacted_by": {
        "session_id": "x",
        "type": "session_actor"
      }
    }
  ],
  "next_page": "page_MjAyNS0wNS0xNFQwMDowMDowMFo="
}
```
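
#### Example (fetch every page)

To read a memory's full retained history, keep passing `next_page` back as `page` until it is `null`. A minimal sketch, assuming `jq` is installed and that the other query parameters should be repeated on each request. The function name `list_all_versions` is hypothetical.

```bash
# Hypothetical helper: print every retained version of one memory, one JSON object per line.
list_all_versions() {
  local memory_id=$1 page='' response
  local -a query

  while true; do
    # Assumption: the filter and limit are resent with every page.
    query=(--data-urlencode "memory_id=$memory_id" --data-urlencode 'limit=100')
    if [ -n "$page" ]; then
      # The token can contain "=", so URL-encode it.
      query+=(--data-urlencode "page=$page")
    fi

    response=$(curl -fsS -G \
      "https://api.anthropic.com/v1/memory_stores/$MEMORY_STORE_ID/memory_versions" \
      "${query[@]}" \
      -H 'anthropic-version: 2026-10-21' \
      -H 'anthropic-beta: agent-memory-2026-07-22' \
      -H "Authorization: Bearer $ANTHROPIC_API_KEY") || return 1

    jq -c '.data[]?' <<< "$response"

    # A null or missing next_page becomes an empty string and ends the loop.
    page=$(jq -r '.next_page // empty' <<< "$response")
    [ -n "$page" ] || break
  done
}
```

The sketch relies on the default `view=basic`. With `view=full`, each page would hold at most 20 versions regardless of `limit`.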

#### Example (Claude Platform on AWS)

```bash
curl https://aws-external-anthropic.$AWS_REGION.api.aws/v1/memory_stores/$MEMORY_STORE_ID/memory_versions \
    -H 'anthropic-version: 2026-10-21' \
    -H 'anthropic-beta: agent-memory-2026-07-22' \
    --aws-sigv4 "aws:amz:$AWS_REGION:aws-external-anthropic" \
    --user "$AWS_ACCESS_KEY_ID:$AWS_SECRET_ACCESS_KEY" \
    -H "x-amz-security-token: $AWS_SESSION_TOKEN" \
    -H "anthropic-workspace-id: $ANTHROPIC_AWS_WORKSPACE_ID"
```

#### Example (Google Cloud, Anthropic managed)

```bash
curl https://claude.googleapis.com/v1/projects/$ANTHROPIC_GOOGLE_CLOUD_PROJECT/locations/global/workspaces/$ANTHROPIC_GOOGLE_CLOUD_WORKSPACE_ID/invoke/v1/memory_stores/$MEMORY_STORE_ID/memory_versions \
    -H 'anthropic-version: 2026-10-21' \
    -H 'anthropic-beta: agent-memory-2026-07-22' \
    -H "Authorization: Bearer $(gcloud auth application-default print-access-token)"
```

### Retrieve a Memory Version

**GET** `/v1/memory_stores/{memory_store_id}/memory_versions/{memory_version_id}`

Retrieve a single memory version by its ID.

#### Path parameters

- `memory_store_id: string`

  The ID of the memory store that holds the version (`memstore_...`).

- `memory_version_id: string`

  The ID of the memory version to retrieve (`memver_...`).

#### Query parameters

- `view: optional BetaManagedAgentsMemoryView`

  Whether a `memory` or `memory_version` in the response includes its `content`. Defaults to `full` on retrieve operations and to `basic` on list, create, and update operations.

  With `full`, list operations return at most 20 items per page.

  - `"basic"`

    Return the object with `content` set to `null`. The `content_size_bytes` and `content_sha256` fields remain populated (unless the version is redacted or records a deletion), so sync clients can diff without fetching content.

  - `"full"`

    Return the object with `content` populated. On list endpoints, `view=full` caps `limit` at 20.
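
The `basic` view is enough to check whether a local copy matches a version. A minimal sketch, assuming `jq` and GNU `sha256sum` are installed and the local file holds exactly the same bytes as the stored `content`; the function name `file_matches_version` is hypothetical.

```bash
# Hypothetical helper. Usage: file_matches_version <memory_version_id> <local_file>
# Exit status: 0 = same digest, 1 = different digest, 2 = no digest to compare.
file_matches_version() {
  local version_id="$1" file="$2" remote_sum local_sum
  # view=basic returns content as null but still includes content_sha256.
  remote_sum=$(curl -sS --fail \
      "https://api.anthropic.com/v1/memory_stores/$MEMORY_STORE_ID/memory_versions/$version_id?view=basic" \
      -H 'anthropic-version: 2026-10-21' \
      -H 'anthropic-beta: agent-memory-2026-07-22' \
      -H "Authorization: Bearer $ANTHROPIC_API_KEY" |
    jq -r '.content_sha256 // empty')
  # Empty means the request failed, or the version is redacted or a deletion.
  [ -n "$remote_sum" ] || return 2
  # Assumption: the file is byte-identical to the stored content when in sync.
  local_sum=$(sha256sum < "$file" | cut -d' ' -f1)
  [ "$remote_sum" = "$local_sum" ]
}
```

A sync client could then request `view=full` only when the function returns 1.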

#### Headers

- `"anthropic-version": optional string`

  The version of the Claude API you want to use.

  Read more about versioning and our version history [here](https://platform.claude.com/docs/en/api/versioning?sdk=http).

- `"anthropic-beta": optional array of AnthropicBeta`

  This endpoint is in beta: requests must send `agent-memory-2026-07-22` or `managed-agents-2026-04-01` in this header.

  - `string`

  - `"computer-use-2024-10-22"`

  - `"computer-use-2025-01-24"`

  - `"output-128k-2025-02-19"`

  - `"mcp-client-2025-04-04"`

  - `"mcp-client-2025-11-20"`

  - `"dev-full-thinking-2025-05-14"`

  - `"interleaved-thinking-2025-05-14"`

  - `"code-execution-2025-05-22"`

  - `"context-1m-2025-08-07"`

  - `"context-management-2025-06-27"`

  - `"model-context-window-exceeded-2025-08-26"`

  - `"fast-mode-2026-02-01"`

  - `"output-300k-2026-03-24"`

  - `"user-profiles-2026-03-24"`

  - `"user-profiles-2026-08-18"`

  - `"user-profiles-2026-09-04"`

  - `"advisor-tool-2026-03-01"`

  - `"managed-agents-2026-04-01"`

  - `"dreaming-2026-04-21"`

  - `"thinking-token-count-2026-05-13"`

  - `"server-side-fallback-2026-06-01"`

  - `"server-side-fallback-2026-07-01"`

  - `"fallback-credit-2026-06-01"`

  - `"fallback-credit-2026-07-01"`

  - `"agent-memory-2026-07-22"`

  - `"mid-conversation-tool-changes-2026-07-01"`

  - `"compact-2026-01-12"`

  - `"computer-use-2025-11-24"`

  - `"mcp-tunnels-2026-06-22"`

  - `"structured-outputs-2025-11-13"`

  - `"task-budgets-2026-03-13"`

  - `"thinking-display-updates-2026-08-18"`

  - `"mid-conversation-output-config-2026-07-01"`

  - `"thinking-binding-controls-2026-08-01"`

  - `"mid-conversation-system-clear-at-2026-08-21"`

  - `"compact-2026-09-04"`

  - `"inline-tools-2026-09-15"`

  - `"mcp-client-2026-09-15"`

  - `"ce-plugins-2026-09-01"`

  - `"spend-limit-reads-2026-09-26"`

  - `"telemetry-destinations-2026-08-11"`

  - `"webhooks-2026-10-07"`

  - `"admin-user-sign-out-2026-10-08"`

  - `"message-threads-2026-08-12"`

  - `"analytics-usage-cost-2026-08-24"`

  - `"experimental-claude-tag-2026-10-21"`

  - `"admin-ip-allowlist-2026-10-22"`

  - `"ce-claude-code-managed-settings-2026-10-06"`

  - `"ce-connectors-2026-09-16"`

  - `"ce-project-tags-2026-10-09"`

  - `"efs-2026-10-01"`

  - `"google-managed-data-controls-2026-09-01"`

  - `"mcp-client-2026-11-21"`

  - `"platform-efs-attestation-2026-11-05"`

  - `"resumption-2026-10-08"`

  - `"thinking-display-titles-2026-12-01"`

  - `"user-profiles-billing-2026-10-01"`

- `"anthropic-workspace-id": optional string`

  Optional header to select the Workspace for this request. The value is a Workspace ID (for example, `wrkspc_011CZkZaBF1tNoB5wlCeusgy`).

  Only needed for credentials that can act on more than one Workspace. A credential that belongs to a specific Workspace may omit it; if sent, it must match that Workspace.

#### Returns

- `BetaManagedAgentsMemoryVersion object`

  One entry in a memory's history, recording a single change and who made it.

  Every change to a memory adds one version. After a version is written, only redaction can change it. Versions belong to the memory store and remain after the memory is deleted. Each version is kept for at least the version retention period after it was written, unless the store itself is deleted.

  Retrieving a redacted version succeeds, with `content`, `path`, `content_size_bytes`, and `content_sha256` set to `null`. Check `redacted_at` to find out whether a version was redacted.

  See the [memory guide](https://platform.claude.com/docs/en/managed-agents/memory?sdk=http#audit-memory-changes) to learn more about memory versions.

  - `type: "memory_version"`

  - `id: string`

    Unique identifier for this version (a `memver_...` value).

  - `created_at: string`

    When this version was written, in RFC 3339 format.

    format: date-time

  - `memory_id: string`

    The ID of the memory that this version belongs to (`mem_...`).

    The ID stays valid after the memory is deleted. Pass it as `memory_id` to [List Memory Versions](https://platform.claude.com/docs/en/api/beta/memory_stores/memory_versions/list?sdk=http) to get the memory's retained versions, including its `deleted` version while the lineage is retained.

  - `memory_store_id: string`

    ID of the memory store this version belongs to (a `memstore_...` value).

  - `operation: BetaManagedAgentsMemoryVersionOperation`

    The kind of mutation this version records: `created`, `modified`, or `deleted`.

    - `"created"`

      The memory was created. This is the first version in any memory's lineage.

    - `"modified"`

      The memory's `content`, `path`, or both were changed via update. Writes the agent makes through the filesystem mount also appear as `modified`.

    - `"deleted"`

      The memory was deleted. The `content`, `content_size_bytes`, and `content_sha256` fields are `null` on this version. The preceding version, while it is retained, records the deleted content's size and hash.

  - `content: optional string or null`

    The memory's UTF-8 text content as of this version. `null` when `view=basic`, when `operation` is `deleted`, or when `redacted_at` is set.

  - `content_sha256: optional string or null`

    Lowercase hex SHA-256 digest of `content` as of this version (64 characters). `null` when `redacted_at` is set or `operation` is `deleted`; otherwise populated regardless of `view`.

  - `content_size_bytes: optional number or null`

    Size of `content` in bytes as of this version. `null` when `redacted_at` is set or `operation` is `deleted`; otherwise populated regardless of `view`.

    format: int32

  - `created_by: optional BetaManagedAgentsActor`

    Who made this change to the memory, or `null` if the author wasn't recorded.

    Redacting the version doesn't change this field. A `session_actor` here is an agent that wrote through the store's mounted filesystem at `/mnt/memory/`. The version doesn't record the API key that created that session, so `created_by` identifies who made the change, not who is ultimately responsible for it.

    You can [retrieve the session](https://platform.claude.com/docs/en/api/beta/sessions/retrieve?sdk=http) to learn more about where the change came from.

    - `BetaManagedAgentsSessionActor object`

      An agent acting during a session, for example through the session's mounted filesystem. It names the session itself, not the user or API key that started the session.

      - `type: "session_actor"`

      - `session_id: string`

        ID of the session (a `sesn_...` value). Look up the session via [Retrieve a session](https://platform.claude.com/docs/en/api/beta/sessions/retrieve?sdk=http) for further provenance.

        minLength: 1

    - `BetaManagedAgentsAPIActor object`

      A direct caller of the public API, identified by the API key that authenticated the request.

      - `type: "api_actor"`

      - `api_key_id: string`

        ID of the API key (an `apikey_...` value). This identifies the key, not the secret.

        minLength: 1

    - `BetaManagedAgentsUserActor object`

      A human user, for example acting through the Anthropic Console.

      - `type: "user_actor"`

      - `user_id: string`

        ID of the user (a `user_...` value).

        minLength: 1

    - `BetaManagedAgentsServiceAccountActor object`

      A workload authenticated as a service account, for example via Workload Identity Federation.

      - `type: "service_account_actor"`

      - `service_account_id: string`

        ID of the service account (a `svac_...` value).

        minLength: 1

  - `path: optional string or null`

    The memory's path at the time of this write. `null` if and only if `redacted_at` is set.

  - `redacted_at: optional string or null`

    When the version was redacted, in RFC 3339 format, or `null` if it hasn't been redacted.

    When set, `content`, `path`, `content_size_bytes`, and `content_sha256` are `null`.

    See the [memory guide](https://platform.claude.com/docs/en/managed-agents/memory?sdk=http#redact-a-version) to learn more about redaction.

    format: date-time

  - `redacted_by: optional BetaManagedAgentsActor`

    Who redacted this version, or `null` if it has not been redacted. In practice this is always an `api_actor`, `user_actor`, or `service_account_actor`, because agents cannot redact versions.
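
Each actor type stores its ID under a different key, so a client branches on `type` first. A minimal sketch, assuming `jq` is installed; the function name `describe_actor` and its output labels are hypothetical.

```bash
# Hypothetical helper. Reads one memory_version object on stdin.
# Usage: describe_actor created_by   (or: describe_actor redacted_by)
# A null or missing actor prints "none"; an unlisted type falls through to the last branch.
describe_actor() {
  jq -r --arg field "$1" '
    .[$field] as $a
    | if $a == null then "none"
      elif $a.type == "session_actor" then "session " + $a.session_id
      elif $a.type == "api_actor" then "api key " + $a.api_key_id
      elif $a.type == "user_actor" then "user " + $a.user_id
      elif $a.type == "service_account_actor" then "service account " + $a.service_account_id
      else "unrecognized actor type " + $a.type
      end'
}
```

Pipe a retrieve response into `describe_actor created_by` to see who wrote the version.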

#### Example

```bash
curl https://api.anthropic.com/v1/memory_stores/$MEMORY_STORE_ID/memory_versions/$MEMORY_VERSION_ID \
    -H 'anthropic-version: 2026-10-21' \
    -H 'anthropic-beta: agent-memory-2026-07-22' \
    -H "Authorization: Bearer $ANTHROPIC_API_KEY"
```

##### Response (200)

```json
{
  "id": "id",
  "created_at": "2019-12-27T18:11:19.117Z",
  "memory_id": "memory_id",
  "memory_store_id": "memory_store_id",
  "operation": "created",
  "type": "memory_version",
  "content": "content",
  "content_sha256": "content_sha256",
  "content_size_bytes": 0,
  "created_by": {
    "session_id": "x",
    "type": "session_actor"
  },
  "path": "path",
  "redacted_at": "2019-12-27T18:11:19.117Z",
  "redacted_by": {
    "session_id": "x",
    "type": "session_actor"
  }
}
```
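
A `null` `content` has three possible causes: redaction, a `deleted` operation, or `view=basic`. One way to tell them apart, assuming `jq` is installed; the function name `content_state` and its output labels are hypothetical.

```bash
# Hypothetical helper. Reads one memory_version object on stdin and prints
# "redacted", "deleted", "omitted" (view=basic), or "present".
# Redaction and deletion are checked first because both null out content in any view.
content_state() {
  jq -r '
    if .redacted_at != null then "redacted"
    elif .operation == "deleted" then "deleted"
    elif .content == null then "omitted"
    else "present"
    end'
}
```

Only the `omitted` case can be resolved by retrieving the version again with `view=full`.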

#### Example (Claude Platform on AWS)

```bash
curl https://aws-external-anthropic.$AWS_REGION.api.aws/v1/memory_stores/$MEMORY_STORE_ID/memory_versions/$MEMORY_VERSION_ID \
    -H 'anthropic-version: 2026-10-21' \
    -H 'anthropic-beta: agent-memory-2026-07-22' \
    --aws-sigv4 "aws:amz:$AWS_REGION:aws-external-anthropic" \
    --user "$AWS_ACCESS_KEY_ID:$AWS_SECRET_ACCESS_KEY" \
    -H "x-amz-security-token: $AWS_SESSION_TOKEN" \
    -H "anthropic-workspace-id: $ANTHROPIC_AWS_WORKSPACE_ID"
```

#### Example (Google Cloud, Anthropic managed)

```bash
curl https://claude.googleapis.com/v1/projects/$ANTHROPIC_GOOGLE_CLOUD_PROJECT/locations/global/workspaces/$ANTHROPIC_GOOGLE_CLOUD_WORKSPACE_ID/invoke/v1/memory_stores/$MEMORY_STORE_ID/memory_versions/$MEMORY_VERSION_ID \
    -H 'anthropic-version: 2026-10-21' \
    -H 'anthropic-beta: agent-memory-2026-07-22' \
    -H "Authorization: Bearer $(gcloud auth application-default print-access-token)"
```

### Redact a Memory Version

**POST** `/v1/memory_stores/{memory_store_id}/memory_versions/{memory_version_id}/redact`

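Redact a memory version. A redacted version returns `null` for `content`, `path`, `content_size_bytes`, and `content_sha256`.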

#### Path parameters

- `memory_store_id: string`

  The ID of the memory store that holds the version (`memstore_...`).

- `memory_version_id: string`

  The ID of the memory version to redact (`memver_...`).

#### Headers

- `"anthropic-version": optional string`

  The version of the Claude API you want to use.

  Read more about versioning and our version history [here](https://platform.claude.com/docs/en/api/versioning?sdk=http).

- `"anthropic-beta": optional array of AnthropicBeta`

  This endpoint is in beta: requests must send `agent-memory-2026-07-22` or `managed-agents-2026-04-01` in this header.

  - `string`

  - `"computer-use-2024-10-22"`

  - `"computer-use-2025-01-24"`

  - `"output-128k-2025-02-19"`

  - `"mcp-client-2025-04-04"`

  - `"mcp-client-2025-11-20"`

  - `"dev-full-thinking-2025-05-14"`

  - `"interleaved-thinking-2025-05-14"`

  - `"code-execution-2025-05-22"`

  - `"context-1m-2025-08-07"`

  - `"context-management-2025-06-27"`

  - `"model-context-window-exceeded-2025-08-26"`

  - `"fast-mode-2026-02-01"`

  - `"output-300k-2026-03-24"`

  - `"user-profiles-2026-03-24"`

  - `"user-profiles-2026-08-18"`

  - `"user-profiles-2026-09-04"`

  - `"advisor-tool-2026-03-01"`

  - `"managed-agents-2026-04-01"`

  - `"dreaming-2026-04-21"`

  - `"thinking-token-count-2026-05-13"`

  - `"server-side-fallback-2026-06-01"`

  - `"server-side-fallback-2026-07-01"`

  - `"fallback-credit-2026-06-01"`

  - `"fallback-credit-2026-07-01"`

  - `"agent-memory-2026-07-22"`

  - `"mid-conversation-tool-changes-2026-07-01"`

  - `"compact-2026-01-12"`

  - `"computer-use-2025-11-24"`

  - `"mcp-tunnels-2026-06-22"`

  - `"structured-outputs-2025-11-13"`

  - `"task-budgets-2026-03-13"`

  - `"thinking-display-updates-2026-08-18"`

  - `"mid-conversation-output-config-2026-07-01"`

  - `"thinking-binding-controls-2026-08-01"`

  - `"mid-conversation-system-clear-at-2026-08-21"`

  - `"compact-2026-09-04"`

  - `"inline-tools-2026-09-15"`

  - `"mcp-client-2026-09-15"`

  - `"ce-plugins-2026-09-01"`

  - `"spend-limit-reads-2026-09-26"`

  - `"telemetry-destinations-2026-08-11"`

  - `"webhooks-2026-10-07"`

  - `"admin-user-sign-out-2026-10-08"`

  - `"message-threads-2026-08-12"`

  - `"analytics-usage-cost-2026-08-24"`

  - `"experimental-claude-tag-2026-10-21"`

  - `"admin-ip-allowlist-2026-10-22"`

  - `"ce-claude-code-managed-settings-2026-10-06"`

  - `"ce-connectors-2026-09-16"`

  - `"ce-project-tags-2026-10-09"`

  - `"efs-2026-10-01"`

  - `"google-managed-data-controls-2026-09-01"`

  - `"mcp-client-2026-11-21"`

  - `"platform-efs-attestation-2026-11-05"`

  - `"resumption-2026-10-08"`

  - `"thinking-display-titles-2026-12-01"`

  - `"user-profiles-billing-2026-10-01"`

- `"anthropic-workspace-id": optional string`

  Optional header to select the Workspace for this request. The value is a Workspace ID (for example, `wrkspc_011CZkZaBF1tNoB5wlCeusgy`).

  Only needed for credentials that can act on more than one Workspace. A credential that belongs to a specific Workspace may omit it; if sent, it must match that Workspace.

#### Returns

- `BetaManagedAgentsMemoryVersion object`

  One entry in a memory's history, recording a single change and who made it.

  Every change to a memory adds one version. After a version is written, only redaction can change it. Versions belong to the memory store and remain after the memory is deleted. Each version is kept for at least the version retention period after it was written, unless the store itself is deleted.

  Retrieving a redacted version succeeds, with `content`, `path`, `content_size_bytes`, and `content_sha256` set to `null`. Check `redacted_at` to find out whether a version was redacted.

  See the [memory guide](https://platform.claude.com/docs/en/managed-agents/memory?sdk=http#audit-memory-changes) to learn more about memory versions.

  - `type: "memory_version"`

  - `id: string`

    Unique identifier for this version (a `memver_...` value).

  - `created_at: string`

    When this version was written, in RFC 3339 format.

    format: date-time

  - `memory_id: string`

    The ID of the memory that this version belongs to (`mem_...`).

    The ID stays valid after the memory is deleted. Pass it as `memory_id` to [List Memory Versions](https://platform.claude.com/docs/en/api/beta/memory_stores/memory_versions/list?sdk=http) to get the memory's retained versions, including its `deleted` version while the lineage is retained.

  - `memory_store_id: string`

    ID of the memory store this version belongs to (a `memstore_...` value).

  - `operation: BetaManagedAgentsMemoryVersionOperation`

    The kind of mutation this version records: `created`, `modified`, or `deleted`.

    - `"created"`

      The memory was created. This is the first version in any memory's lineage.

    - `"modified"`

      The memory's `content`, `path`, or both were changed via update. Writes the agent makes through the filesystem mount also appear as `modified`.

    - `"deleted"`

      The memory was deleted. The `content`, `content_size_bytes`, and `content_sha256` fields are `null` on this version. The preceding version, while it is retained, records the deleted content's size and hash.

  - `content: optional string or null`

    The memory's UTF-8 text content as of this version. `null` when `view=basic`, when `operation` is `deleted`, or when `redacted_at` is set.

  - `content_sha256: optional string or null`

    Lowercase hex SHA-256 digest of `content` as of this version (64 characters). `null` when `redacted_at` is set or `operation` is `deleted`; otherwise populated regardless of `view`.

  - `content_size_bytes: optional number or null`

    Size of `content` in bytes as of this version. `null` when `redacted_at` is set or `operation` is `deleted`; otherwise populated regardless of `view`.

    format: int32

  - `created_by: optional BetaManagedAgentsActor`

    Who made this change to the memory, or `null` if the author wasn't recorded.

    Redacting the version doesn't change this field. A `session_actor` here is an agent that wrote through the store's mounted filesystem at `/mnt/memory/`. The version doesn't record the API key that created that session, so `created_by` identifies who made the change, not who is ultimately responsible for it.

    You can [retrieve the session](https://platform.claude.com/docs/en/api/beta/sessions/retrieve?sdk=http) to learn more about where the change came from.

    - `BetaManagedAgentsSessionActor object`

      An agent acting during a session, for example through the session's mounted filesystem. It names the session itself, not the user or API key that started the session.

      - `type: "session_actor"`

      - `session_id: string`

        ID of the session (a `sesn_...` value). Look up the session via [Retrieve a session](https://platform.claude.com/docs/en/api/beta/sessions/retrieve?sdk=http) for further provenance.

        minLength: 1

    - `BetaManagedAgentsAPIActor object`

      A direct caller of the public API, identified by the API key that authenticated the request.

      - `type: "api_actor"`

      - `api_key_id: string`

        ID of the API key (an `apikey_...` value). This identifies the key, not the secret.

        minLength: 1

    - `BetaManagedAgentsUserActor object`

      A human user, for example acting through the Anthropic Console.

      - `type: "user_actor"`

      - `user_id: string`

        ID of the user (a `user_...` value).

        minLength: 1

    - `BetaManagedAgentsServiceAccountActor object`

      A workload authenticated as a service account, for example via Workload Identity Federation.

      - `type: "service_account_actor"`

      - `service_account_id: string`

        ID of the service account (a `svac_...` value).

        minLength: 1

  - `path: optional string or null`

    The memory's path at the time of this write. `null` if and only if `redacted_at` is set.

  - `redacted_at: optional string or null`

    When the version was redacted, in RFC 3339 format, or `null` if it hasn't been redacted.

    When set, `content`, `path`, `content_size_bytes`, and `content_sha256` are `null`.

    See the [memory guide](https://platform.claude.com/docs/en/managed-agents/memory?sdk=http#redact-a-version) to learn more about redaction.

    format: date-time

  - `redacted_by: optional BetaManagedAgentsActor`

    Who redacted this version, or `null` if it has not been redacted. In practice this is always an `api_actor`, `user_actor`, or `service_account_actor`, because agents cannot redact versions.
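
Each redact call targets one version, and versions remain after the memory is deleted, so it can help to list which versions of a memory are still unredacted. A minimal sketch, assuming `jq` is installed and `memory_id` is sent as a query parameter to List Memory Versions; the function name `unredacted_version_ids` is hypothetical.

```bash
# Hypothetical helper. Usage: unredacted_version_ids <memory_id>
# Prints the IDs of versions whose redacted_at is null. Reads the first page only.
unredacted_version_ids() {
  # Assumption: memory_id is a query parameter on the list endpoint.
  curl -sS --fail -G \
      "https://api.anthropic.com/v1/memory_stores/$MEMORY_STORE_ID/memory_versions" \
      --data-urlencode "memory_id=$1" \
      -H 'anthropic-version: 2026-10-21' \
      -H 'anthropic-beta: agent-memory-2026-07-22' \
      -H "Authorization: Bearer $ANTHROPIC_API_KEY" |
    jq -r '.data[] | select(.redacted_at == null) | .id'
}
```

For a long history, follow `next_page` to cover the remaining pages.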

#### Example

```bash
curl https://api.anthropic.com/v1/memory_stores/$MEMORY_STORE_ID/memory_versions/$MEMORY_VERSION_ID/redact \
    -X POST \
    -H 'Content-Length: 0' \
    -H 'anthropic-version: 2026-10-21' \
    -H 'anthropic-beta: agent-memory-2026-07-22' \
    -H "Authorization: Bearer $ANTHROPIC_API_KEY"
```

##### Response (200)

```json
{
  "id": "id",
  "created_at": "2019-12-27T18:11:19.117Z",
  "memory_id": "memory_id",
  "memory_store_id": "memory_store_id",
  "operation": "created",
  "type": "memory_version",
  "content": "content",
  "content_sha256": "content_sha256",
  "content_size_bytes": 0,
  "created_by": {
    "session_id": "x",
    "type": "session_actor"
  },
  "path": "path",
  "redacted_at": "2019-12-27T18:11:19.117Z",
  "redacted_by": {
    "session_id": "x",
    "type": "session_actor"
  }
}
```
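
A script can confirm the redaction from the response instead of relying on the status code alone. A minimal sketch, assuming `jq` is installed and the response reflects the version after redaction; the function name `redact_version` is hypothetical.

```bash
# Hypothetical helper. Usage: redact_version <memory_version_id>
# Exits 0 only if the request succeeds and the response looks redacted.
redact_version() {
  local body
  body=$(curl -sS --fail -X POST \
      "https://api.anthropic.com/v1/memory_stores/$MEMORY_STORE_ID/memory_versions/$1/redact" \
      -H 'Content-Length: 0' \
      -H 'anthropic-version: 2026-10-21' \
      -H 'anthropic-beta: agent-memory-2026-07-22' \
      -H "Authorization: Bearer $ANTHROPIC_API_KEY") || return 1
  # Assumption: the body is the version after redaction.
  # jq -e exits non-zero when the expression evaluates to false.
  printf '%s\n' "$body" | jq -e '
    .redacted_at != null
    and ([.content, .path, .content_size_bytes, .content_sha256] | all(. == null))' > /dev/null
}
```

For example, `redact_version "$MEMORY_VERSION_ID" && echo redacted` prints only when both checks pass.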

#### Example (Claude Platform on AWS)

```bash
curl https://aws-external-anthropic.$AWS_REGION.api.aws/v1/memory_stores/$MEMORY_STORE_ID/memory_versions/$MEMORY_VERSION_ID/redact \
    -X POST \
    -H 'anthropic-version: 2026-10-21' \
    -H 'anthropic-beta: agent-memory-2026-07-22' \
    --aws-sigv4 "aws:amz:$AWS_REGION:aws-external-anthropic" \
    --user "$AWS_ACCESS_KEY_ID:$AWS_SECRET_ACCESS_KEY" \
    -H "x-amz-security-token: $AWS_SESSION_TOKEN" \
    -H "anthropic-workspace-id: $ANTHROPIC_AWS_WORKSPACE_ID"
```

#### Example (Google Cloud, Anthropic managed)

```bash
curl https://claude.googleapis.com/v1/projects/$ANTHROPIC_GOOGLE_CLOUD_PROJECT/locations/global/workspaces/$ANTHROPIC_GOOGLE_CLOUD_WORKSPACE_ID/invoke/v1/memory_stores/$MEMORY_STORE_ID/memory_versions/$MEMORY_VERSION_ID/redact \
    -X POST \
    -H 'Content-Length: 0' \
    -H 'anthropic-version: 2026-10-21' \
    -H 'anthropic-beta: agent-memory-2026-07-22' \
    -H "Authorization: Bearer $(gcloud auth application-default print-access-token)"
```