---
title: Memory Versions (Amazon Bedrock)
url: https://platform.claude.com/docs/en/api/beta/bedrock/memory_stores/memory_versions
---

# Memory Versions (Amazon Bedrock)

## List Memory Versions

**GET** `/anthropic/v1/memory_stores/{memory_store_id}/memory_versions`

Lists the memory versions in a memory store, newest first.

### Path parameters

- `memory_store_id: string`

  The ID of the memory store whose version history to list (`memstore_...`).

### Query parameters

- `"created_at[gte]": optional string`

  Return versions created at or after this time (inclusive).

  format: date-time

- `"created_at[lte]": optional string`

  Return versions created at or before this time (inclusive).

  format: date-time

- `created_by_me: optional boolean`

  When `true`, return only versions that the caller wrote through the API. Defaults to `false`.

- `limit: optional number`

  The maximum number of versions to return per page, from 1 to 100. Defaults to 20. With `view=full`, a page holds at most 20 versions.

  format: int32

- `memory_id: optional string`

  Return only versions of the memory with this ID (`mem_...`). The filter follows renames and still works after the memory is deleted.

- `operation: optional BetaManagedAgentsMemoryVersionOperation`

  Return only versions that record this kind of change.

  - `"created"`

    The memory was created. This is the first version in any memory's lineage.

  - `"modified"`

    The memory's `content`, `path`, or both were changed via update. Writes the agent makes through the filesystem mount also appear as `modified`.

  - `"deleted"`

    The memory was deleted. The `content`, `content_size_bytes`, and `content_sha256` fields are `null` on this version. The preceding version, while it is retained, records the deleted content's size and hash.

- `page: optional string`

  Opaque pagination cursor: the `next_page` value from a previous response.

- `session_id: optional string`

  Return only versions written by an agent in the session with this ID (`sesn_...`).

- `session_thread_id: optional string`

  Return only versions written by the agent of the thread with this ID (`sthr_...`).

- `tool_use_id: optional string`

  Return only the version appended by the tool call with this `agent.tool_use` event ID (`sevt_...`), if that call appended one.

- `view: optional BetaManagedAgentsMemoryView`

  Whether a `memory` or `memory_version` in the response includes its `content`. Defaults to `full` on retrieve operations and to `basic` on list, create, and update operations.

  With `full`, list operations return at most 20 items per page.

  - `"basic"`

    Return the object with `content` set to `null`. The `content_size_bytes` and `content_sha256` fields remain populated, so sync clients can diff without fetching content.

  - `"full"`

    Return the object with `content` populated. On list endpoints, `view=full` caps `limit` at 20.
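
As a minimal sketch of combining these filters, the function below asks for the `modified` versions of one memory within a time window. The function name `list_modifications` is hypothetical. It reuses the environment variables and SigV4 signing from this page's curl examples.

```bash
# Hypothetical helper: list the `modified` versions of one memory in a time window.
list_modifications() {
  local memory_id=$1 window_start=$2 window_end=$3

  # -G sends the --data-urlencode pairs as a query string. curl encodes only the
  # value of each pair, so the brackets in the names are written as %5B and %5D.
  curl -sS -G "https://bedrock.$AWS_REGION.amazonaws.com/anthropic/v1/memory_stores/$MEMORY_STORE_ID/memory_versions" \
      --data-urlencode "created_at%5Bgte%5D=$window_start" \
      --data-urlencode "created_at%5Blte%5D=$window_end" \
      --data-urlencode "memory_id=$memory_id" \
      --data-urlencode "operation=modified" \
      -H 'anthropic-version: 2026-10-21' \
      -H 'anthropic-beta: managed-agents-2026-04-01' \
      --aws-sigv4 "aws:amz:$AWS_REGION:bedrock" \
      --user "$AWS_ACCESS_KEY_ID:$AWS_SECRET_ACCESS_KEY" \
      -H "x-amz-security-token: $AWS_SESSION_TOKEN"
}

# Usage (illustrative window; both bounds are inclusive):
#   list_modifications "$MEMORY_ID" 2026-03-01T00:00:00Z 2026-03-31T23:59:59Z
```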

### Headers

- `"anthropic-version": optional string`

  The version of the Claude API you want to use.

  Read more in the [versioning and version history documentation](https://platform.claude.com/docs/en/api/versioning?sdk=http).

- `"anthropic-beta": optional array of AnthropicBeta`

  This endpoint is in beta: requests must send `managed-agents-2026-04-01` in this header.

  - `string`

  - `"computer-use-2024-10-22"`

  - `"computer-use-2025-01-24"`

  - `"output-128k-2025-02-19"`

  - `"mcp-client-2025-04-04"`

  - `"mcp-client-2025-11-20"`

  - `"dev-full-thinking-2025-05-14"`

  - `"interleaved-thinking-2025-05-14"`

  - `"code-execution-2025-05-22"`

  - `"context-1m-2025-08-07"`

  - `"context-management-2025-06-27"`

  - `"model-context-window-exceeded-2025-08-26"`

  - `"fast-mode-2026-02-01"`

  - `"output-300k-2026-03-24"`

  - `"user-profiles-2026-03-24"`

  - `"user-profiles-2026-08-18"`

  - `"user-profiles-2026-09-04"`

  - `"advisor-tool-2026-03-01"`

  - `"managed-agents-2026-04-01"`

  - `"dreaming-2026-04-21"`

  - `"thinking-token-count-2026-05-13"`

  - `"server-side-fallback-2026-06-01"`

  - `"server-side-fallback-2026-07-01"`

  - `"fallback-credit-2026-06-01"`

  - `"fallback-credit-2026-07-01"`

  - `"agent-memory-2026-07-22"`

  - `"mid-conversation-tool-changes-2026-07-01"`

  - `"compact-2026-01-12"`

  - `"computer-use-2025-11-24"`

  - `"mcp-tunnels-2026-06-22"`

  - `"structured-outputs-2025-11-13"`

  - `"task-budgets-2026-03-13"`

  - `"thinking-display-updates-2026-08-18"`

  - `"mid-conversation-output-config-2026-07-01"`

  - `"thinking-binding-controls-2026-08-01"`

  - `"mid-conversation-system-clear-at-2026-08-21"`

  - `"compact-2026-09-04"`

  - `"inline-tools-2026-09-15"`

  - `"mcp-client-2026-09-15"`

  - `"ce-plugins-2026-09-01"`

  - `"spend-limit-reads-2026-09-26"`

  - `"telemetry-destinations-2026-08-11"`

  - `"webhooks-2026-10-07"`

  - `"admin-user-sign-out-2026-10-08"`

  - `"message-threads-2026-08-12"`

  - `"analytics-usage-cost-2026-08-24"`

  - `"experimental-claude-tag-2026-10-21"`

  - `"admin-ip-allowlist-2026-10-22"`

  - `"ce-claude-code-managed-settings-2026-10-06"`

  - `"ce-connectors-2026-09-16"`

  - `"ce-project-tags-2026-10-09"`

  - `"efs-2026-10-01"`

  - `"google-managed-data-controls-2026-09-01"`

  - `"mcp-client-2026-11-21"`

  - `"platform-efs-attestation-2026-11-05"`

  - `"resumption-2026-10-08"`

  - `"thinking-display-titles-2026-12-01"`

  - `"user-profiles-billing-2026-10-01"`

### Returns

- `data: array of BetaManagedAgentsBedrockMemoryVersion`

  Memory versions on this page, newest first.

  - `type: "memory_version"`

  - `id: string`

    Unique identifier for this version (a `memver_...` value).

    pattern: ^memver_(local_)?[0-9A-Za-z]{24}$

  - `content: string or null`

    The memory's UTF-8 text content as of this version. `null` when `view=basic`, when `operation` is `deleted`, or when redacted.

  - `content_sha256: string or null`

    Lowercase hex SHA-256 digest of `content` as of this version (64 characters). `null` when `operation` is `deleted` or when redacted.

  - `content_size_bytes: number or null`

    Size of `content` in bytes as of this version. `null` when `operation` is `deleted` or when redacted.

    format: int32

  - `created_at: string`

    When this version was written.

    format: date-time

  - `created_by: BetaManagedAgentsBedrockMemoryActor`

    Who made this change to the memory. Redacting the version doesn't change this field.

    - `BetaManagedAgentsBedrockSessionActor object`

      A write that an agent made through a memory tool.

      - `type: "session_actor"`

      - `session_id: string`

        ID of the session (`sesn_...`).

      - `session_thread_id: string`

        ID of the thread whose agent made the call (`sthr_...`).

        pattern: ^sthr_(local_)?01[1-9A-HJ-NP-Za-km-z]{22}$

      - `tool_use_id: string`

        The `id` of the call's `agent.tool_use` event (`sevt_...`).

        pattern: ^sevt_(local_)?01[1-9A-HJ-NP-Za-km-z]{22}$

    - `BetaManagedAgentsPersonActor object`

      A person who signed in through an identity provider.

      - `type: "person_actor"`

      - `issuer: string`

        The person's identity provider.

        maxLength: 512

      - `subject: string`

        The person's subject at that identity provider.

        maxLength: 1024

    - `BetaManagedAgentsRoleActor object`

      An IAM role.

      - `type: "role_actor"`

      - `arn: string`

        The IAM role's ARN.

        maxLength: 768

      - `role_id: string`

        The IAM role's unique ID.

        maxLength: 128

    - `BetaManagedAgentsIAMUserActor object`

      An IAM user.

      - `type: "iam_user_actor"`

      - `arn: string`

        The IAM user's ARN at the time of the request. Renaming the user changes its ARN but not its ID.

        maxLength: 768

      - `iam_user_id: string`

        The IAM user's unique ID.

        maxLength: 128

    - `BetaManagedAgentsRootUserActor object`

      The root user of an AWS account.

      - `type: "root_user_actor"`

      - `arn: string`

        The root user's ARN.

        maxLength: 768

  - `memory_id: string`

    The ID of the memory that this version belongs to (`mem_...`). It stays valid as a filter after the memory is deleted.

    pattern: ^mem_(local_)?[0-9A-Za-z]{24}$

  - `memory_store_id: string`

    ID of the memory store this version belongs to (a `memstore_...` value).

    pattern: ^memstore_(local_)?[0-9A-Za-z]{24}$

  - `operation: BetaManagedAgentsMemoryVersionOperation`

    The kind of change this version records: `created`, `modified`, or `deleted`.

    - `"created"`

      The memory was created. This is the first version in any memory's lineage.

    - `"modified"`

      The memory's `content`, `path`, or both were changed via update. Writes the agent makes through the filesystem mount also appear as `modified`.

    - `"deleted"`

      The memory was deleted. The `content`, `content_size_bytes`, and `content_sha256` fields are `null` on this version. The preceding version, while it is retained, records the deleted content's size and hash.

  - `path: string or null`

    The memory's path at the time of this write. `null` when redacted.

  - `redacted_at: string or null`

    When the version was redacted, or `null` if it hasn't been.

    format: date-time

  - `redacted_by: BetaManagedAgentsCallerIdentity or null`

    The caller that redacted this version, or `null` if it has not been redacted. This is never a session, because no memory tool redacts.

    - `BetaManagedAgentsPersonActor object`

      A person who signed in through an identity provider.

    - `BetaManagedAgentsRoleActor object`

      An IAM role.

    - `BetaManagedAgentsIAMUserActor object`

      An IAM user.

    - `BetaManagedAgentsRootUserActor object`

      The root user of an AWS account.

- `next_page: string or null`

  Opaque cursor for the next page, or `null` if there are no more results.

  pattern: ^page_[A-Za-z0-9_-]+$
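
One way to walk the full history is to pass each `next_page` value back as `page` until it is `null`. The sketch below assumes `jq` is installed, and the function name `list_all_version_ids` is hypothetical.

```bash
# Hypothetical helper: print the ID of every version in the store, one per line.
# Assumption: jq is available for parsing the JSON responses.
list_all_version_ids() {
  local base="https://bedrock.$AWS_REGION.amazonaws.com/anthropic/v1/memory_stores/$MEMORY_STORE_ID/memory_versions"
  local page="" body

  while :; do
    # The first request omits `page`; later requests append the previous cursor.
    body=$(curl -sS --fail "$base?limit=100${page:+&page=$page}" \
        -H 'anthropic-version: 2026-10-21' \
        -H 'anthropic-beta: managed-agents-2026-04-01' \
        --aws-sigv4 "aws:amz:$AWS_REGION:bedrock" \
        --user "$AWS_ACCESS_KEY_ID:$AWS_SECRET_ACCESS_KEY" \
        -H "x-amz-security-token: $AWS_SESSION_TOKEN") || return 1

    printf '%s' "$body" | jq -r '.data[].id'

    # `// empty` turns a null cursor into an empty string, which ends the loop.
    page=$(printf '%s' "$body" | jq -r '.next_page // empty')
    [ -n "$page" ] || break
  done
}

# Usage:
#   list_all_version_ids > version_ids.txt
```

The cursor goes into the URL without encoding because its pattern allows only letters, digits, `_`, and `-`.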

### Example

```bash
# The x-amz-security-token header is needed only with temporary AWS credentials.
curl "https://bedrock.$AWS_REGION.amazonaws.com/anthropic/v1/memory_stores/$MEMORY_STORE_ID/memory_versions" \
    -H 'anthropic-version: 2026-10-21' \
    -H 'anthropic-beta: managed-agents-2026-04-01' \
    --aws-sigv4 "aws:amz:$AWS_REGION:bedrock" \
    --user "$AWS_ACCESS_KEY_ID:$AWS_SECRET_ACCESS_KEY" \
    -H "x-amz-security-token: $AWS_SESSION_TOKEN"
```

#### Response (200)

```json
{
  "data": [
    {
      "id": "memver_011CZkZBJq5dWxk9fVLNcPht",
      "content": null,
      "content_sha256": "ba7936d94c84d948a2232088f78228f175df6a8353b2d5bc9228eee5794a0024",
      "content_size_bytes": 28,
      "created_at": "2026-03-15T10:00:00Z",
      "created_by": {
        "session_id": "sesn_011CZkZAtmR3yMPDzynEDxu7",
        "session_thread_id": "sthr_011CZkZVWa6oJjw1rgXZpnBt",
        "tool_use_id": "sevt_011CZkZHLu7fYzm1hXNPeRjv",
        "type": "session_actor"
      },
      "memory_id": "mem_011CZkZ9X2dpNyB6YbtxvB6e",
      "memory_store_id": "memstore_01Wf3kQ8tZxB2mVr7HcJ4aNd",
      "operation": "created",
      "path": "/preferences/formatting.md",
      "redacted_at": null,
      "redacted_by": null,
      "type": "memory_version"
    }
  ],
  "next_page": "page_N"
}
```
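
A `deleted` version has no size or hash of its own, but the version before it records them while it is retained. The sketch below reads them from a list response. It assumes `jq` is installed and that the response was filtered with `memory_id`, so neighboring entries belong to the same memory. The function name `deleted_content_fingerprint` is hypothetical.

```bash
# Hypothetical helper: read a list response on stdin and print the path, size, and
# hash of the content that a `deleted` version removed.
# Assumption: the response was filtered by memory_id, so entries share one memory.
deleted_content_fingerprint() {
  # Versions are newest first, so the preceding version sits at the next index.
  jq -r '
    .data as $versions
    | range(0; ($versions | length) - 1) as $i
    | select($versions[$i].operation == "deleted")
    | $versions[$i + 1]
    | "\(.path) \(.content_size_bytes) \(.content_sha256)"
  '
}

# Usage, with a list response saved to a file:
#   deleted_content_fingerprint < versions.json
```

The function prints nothing when the preceding version is not on the same page, and prints `null` values when that version was redacted.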

## Retrieve a Memory Version

**GET** `/anthropic/v1/memory_stores/{memory_store_id}/memory_versions/{memory_version_id}`

Retrieves a single memory version by its ID.

### Path parameters

- `memory_store_id: string`

  The ID of the memory store that holds the version (`memstore_...`).

- `memory_version_id: string`

  The ID of the memory version to retrieve (`memver_...`).

### Query parameters

- `view: optional BetaManagedAgentsMemoryView`

  Whether a `memory` or `memory_version` in the response includes its `content`. Defaults to `full` on retrieve operations and to `basic` on list, create, and update operations.

  With `full`, list operations return at most 20 items per page.

  - `"basic"`

    Return the object with `content` set to `null`. The `content_size_bytes` and `content_sha256` fields remain populated, so sync clients can diff without fetching content.

  - `"full"`

    Return the object with `content` populated. On list endpoints, `view=full` caps `limit` at 20.
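
To illustrate how a sync client might diff without fetching content, the sketch below compares a local file's SHA-256 digest with the version's `content_sha256` under `view=basic`. It assumes `jq` and `sha256sum` are installed and that the local file holds the memory's exact bytes. The function name `matches_version` and its exit codes are hypothetical.

```bash
# Hypothetical helper: check whether a local file matches a memory version.
# Exit codes (chosen for this sketch): 0 = same, 1 = different, 2 = no hash available.
# Assumption: jq and sha256sum are available.
matches_version() {
  local file=$1 version_id=$2 remote_hash local_hash

  # view=basic omits `content` but keeps `content_sha256`.
  remote_hash=$(curl -sS --fail "https://bedrock.$AWS_REGION.amazonaws.com/anthropic/v1/memory_stores/$MEMORY_STORE_ID/memory_versions/$version_id?view=basic" \
      -H 'anthropic-version: 2026-10-21' \
      -H 'anthropic-beta: managed-agents-2026-04-01' \
      --aws-sigv4 "aws:amz:$AWS_REGION:bedrock" \
      --user "$AWS_ACCESS_KEY_ID:$AWS_SECRET_ACCESS_KEY" \
      -H "x-amz-security-token: $AWS_SESSION_TOKEN" \
    | jq -r '.content_sha256 // empty')

  # Empty when the version is deleted or redacted, or when the request failed.
  [ -n "$remote_hash" ] || return 2

  # sha256sum prints a lowercase hex digest, the same form the API returns.
  local_hash=$(sha256sum < "$file" | cut -d' ' -f1)
  [ "$local_hash" = "$remote_hash" ]
}

# Usage:
#   matches_version ./formatting.md "$MEMORY_VERSION_ID" && echo "up to date"
```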

### Headers

- `"anthropic-version": optional string`

  The version of the Claude API you want to use.

  Read more in the [versioning and version history documentation](https://platform.claude.com/docs/en/api/versioning?sdk=http).

- `"anthropic-beta": optional array of AnthropicBeta`

  This endpoint is in beta: requests must send `managed-agents-2026-04-01` in this header.

  - `string`

  - `"computer-use-2024-10-22"`

  - `"computer-use-2025-01-24"`

  - `"output-128k-2025-02-19"`

  - `"mcp-client-2025-04-04"`

  - `"mcp-client-2025-11-20"`

  - `"dev-full-thinking-2025-05-14"`

  - `"interleaved-thinking-2025-05-14"`

  - `"code-execution-2025-05-22"`

  - `"context-1m-2025-08-07"`

  - `"context-management-2025-06-27"`

  - `"model-context-window-exceeded-2025-08-26"`

  - `"fast-mode-2026-02-01"`

  - `"output-300k-2026-03-24"`

  - `"user-profiles-2026-03-24"`

  - `"user-profiles-2026-08-18"`

  - `"user-profiles-2026-09-04"`

  - `"advisor-tool-2026-03-01"`

  - `"managed-agents-2026-04-01"`

  - `"dreaming-2026-04-21"`

  - `"thinking-token-count-2026-05-13"`

  - `"server-side-fallback-2026-06-01"`

  - `"server-side-fallback-2026-07-01"`

  - `"fallback-credit-2026-06-01"`

  - `"fallback-credit-2026-07-01"`

  - `"agent-memory-2026-07-22"`

  - `"mid-conversation-tool-changes-2026-07-01"`

  - `"compact-2026-01-12"`

  - `"computer-use-2025-11-24"`

  - `"mcp-tunnels-2026-06-22"`

  - `"structured-outputs-2025-11-13"`

  - `"task-budgets-2026-03-13"`

  - `"thinking-display-updates-2026-08-18"`

  - `"mid-conversation-output-config-2026-07-01"`

  - `"thinking-binding-controls-2026-08-01"`

  - `"mid-conversation-system-clear-at-2026-08-21"`

  - `"compact-2026-09-04"`

  - `"inline-tools-2026-09-15"`

  - `"mcp-client-2026-09-15"`

  - `"ce-plugins-2026-09-01"`

  - `"spend-limit-reads-2026-09-26"`

  - `"telemetry-destinations-2026-08-11"`

  - `"webhooks-2026-10-07"`

  - `"admin-user-sign-out-2026-10-08"`

  - `"message-threads-2026-08-12"`

  - `"analytics-usage-cost-2026-08-24"`

  - `"experimental-claude-tag-2026-10-21"`

  - `"admin-ip-allowlist-2026-10-22"`

  - `"ce-claude-code-managed-settings-2026-10-06"`

  - `"ce-connectors-2026-09-16"`

  - `"ce-project-tags-2026-10-09"`

  - `"efs-2026-10-01"`

  - `"google-managed-data-controls-2026-09-01"`

  - `"mcp-client-2026-11-21"`

  - `"platform-efs-attestation-2026-11-05"`

  - `"resumption-2026-10-08"`

  - `"thinking-display-titles-2026-12-01"`

  - `"user-profiles-billing-2026-10-01"`

### Returns

- `BetaManagedAgentsBedrockMemoryVersion object`

  One entry in a memory's history on Amazon Bedrock, recording a single change and who made it.

  Every change to a memory adds one version, whether it came through the API or through a memory tool. Retrieving a redacted version succeeds, with `content`, `path`, `content_size_bytes`, and `content_sha256` set to `null`. Check `redacted_at` to find out whether a version was redacted.

  - `type: "memory_version"`

  - `id: string`

    Unique identifier for this version (a `memver_...` value).

    pattern: ^memver_(local_)?[0-9A-Za-z]{24}$

  - `content: string or null`

    The memory's UTF-8 text content as of this version. `null` when `view=basic`, when `operation` is `deleted`, or when redacted.

  - `content_sha256: string or null`

    Lowercase hex SHA-256 digest of `content` as of this version (64 characters). `null` when `operation` is `deleted` or when redacted.

  - `content_size_bytes: number or null`

    Size of `content` in bytes as of this version. `null` when `operation` is `deleted` or when redacted.

    format: int32

  - `created_at: string`

    When this version was written.

    format: date-time

  - `created_by: BetaManagedAgentsBedrockMemoryActor`

    Who made this change to the memory. Redacting the version doesn't change this field.

    - `BetaManagedAgentsBedrockSessionActor object`

      A write that an agent made through a memory tool.

      - `type: "session_actor"`

      - `session_id: string`

        ID of the session (`sesn_...`).

      - `session_thread_id: string`

        ID of the thread whose agent made the call (`sthr_...`).

        pattern: ^sthr_(local_)?01[1-9A-HJ-NP-Za-km-z]{22}$

      - `tool_use_id: string`

        The `id` of the call's `agent.tool_use` event (`sevt_...`).

        pattern: ^sevt_(local_)?01[1-9A-HJ-NP-Za-km-z]{22}$

    - `BetaManagedAgentsPersonActor object`

      A person who signed in through an identity provider.

      - `type: "person_actor"`

      - `issuer: string`

        The person's identity provider.

        maxLength: 512

      - `subject: string`

        The person's subject at that identity provider.

        maxLength: 1024

    - `BetaManagedAgentsRoleActor object`

      An IAM role.

      - `type: "role_actor"`

      - `arn: string`

        The IAM role's ARN.

        maxLength: 768

      - `role_id: string`

        The IAM role's unique ID.

        maxLength: 128

    - `BetaManagedAgentsIAMUserActor object`

      An IAM user.

      - `type: "iam_user_actor"`

      - `arn: string`

        The IAM user's ARN at the time of the request. Renaming the user changes its ARN but not its ID.

        maxLength: 768

      - `iam_user_id: string`

        The IAM user's unique ID.

        maxLength: 128

    - `BetaManagedAgentsRootUserActor object`

      The root user of an AWS account.

      - `type: "root_user_actor"`

      - `arn: string`

        The root user's ARN.

        maxLength: 768

  - `memory_id: string`

    The ID of the memory that this version belongs to (`mem_...`). It stays valid as a filter after the memory is deleted.

    pattern: ^mem_(local_)?[0-9A-Za-z]{24}$

  - `memory_store_id: string`

    ID of the memory store this version belongs to (a `memstore_...` value).

    pattern: ^memstore_(local_)?[0-9A-Za-z]{24}$

  - `operation: BetaManagedAgentsMemoryVersionOperation`

    The kind of change this version records: `created`, `modified`, or `deleted`.

    - `"created"`

      The memory was created. This is the first version in any memory's lineage.

    - `"modified"`

      The memory's `content`, `path`, or both were changed via update. Writes the agent makes through the filesystem mount also appear as `modified`.

    - `"deleted"`

      The memory was deleted. The `content`, `content_size_bytes`, and `content_sha256` fields are `null` on this version. The preceding version, while it is retained, records the deleted content's size and hash.

  - `path: string or null`

    The memory's path at the time of this write. `null` when redacted.

  - `redacted_at: string or null`

    When the version was redacted, or `null` if it hasn't been.

    format: date-time

  - `redacted_by: BetaManagedAgentsCallerIdentity or null`

    The caller that redacted this version, or `null` if it has not been redacted. This is never a session, because no memory tool redacts.

    - `BetaManagedAgentsPersonActor object`

      A person who signed in through an identity provider.

    - `BetaManagedAgentsRoleActor object`

      An IAM role.

    - `BetaManagedAgentsIAMUserActor object`

      An IAM user.

    - `BetaManagedAgentsRootUserActor object`

      The root user of an AWS account.
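
Because `content` can be `null` for three different reasons, a client may want to tell them apart. The sketch below does so with `redacted_at` and `operation`. It assumes `jq` is installed; the function name `content_status` and its labels are hypothetical.

```bash
# Hypothetical helper: read one memory version on stdin and report the state of
# its `content`. The labels are chosen for this sketch and are not API values.
# Assumption: jq is available.
content_status() {
  # Redaction is checked first, using `redacted_at`. A null `content` that is
  # neither redacted nor deleted is attributed to view=basic.
  jq -r '
    if .redacted_at != null then "redacted"
    elif .operation == "deleted" then "deleted"
    elif .content == null then "omitted"
    else "present"
    end
  '
}

# Usage, with a retrieved version saved to a file:
#   content_status < version.json
```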

### Example

```bash
curl https://bedrock.$AWS_REGION.amazonaws.com/anthropic/v1/memory_stores/$MEMORY_STORE_ID/memory_versions/$MEMORY_VERSION_ID \
    -H 'anthropic-version: 2026-10-21' \
    -H 'anthropic-beta: managed-agents-2026-04-01' \
    --aws-sigv4 "aws:amz:$AWS_REGION:bedrock" \
    --user "$AWS_ACCESS_KEY_ID:$AWS_SECRET_ACCESS_KEY" \
    -H "x-amz-security-token: $AWS_SESSION_TOKEN"
```

#### Response (200)

```json
{
  "id": "memver_011CZkZBJq5dWxk9fVLNcPht",
  "content": null,
  "content_sha256": "ba7936d94c84d948a2232088f78228f175df6a8353b2d5bc9228eee5794a0024",
  "content_size_bytes": 28,
  "created_at": "2026-03-15T10:00:00Z",
  "created_by": {
    "session_id": "sesn_011CZkZAtmR3yMPDzynEDxu7",
    "session_thread_id": "sthr_011CZkZVWa6oJjw1rgXZpnBt",
    "tool_use_id": "sevt_011CZkZHLu7fYzm1hXNPeRjv",
    "type": "session_actor"
  },
  "memory_id": "mem_011CZkZ9X2dpNyB6YbtxvB6e",
  "memory_store_id": "memstore_01Wf3kQ8tZxB2mVr7HcJ4aNd",
  "operation": "created",
  "path": "/preferences/formatting.md",
  "redacted_at": null,
  "redacted_by": null,
  "type": "memory_version"
}
```

## Redact a Memory Version

**POST** `/anthropic/v1/memory_stores/{memory_store_id}/memory_versions/{memory_version_id}/redact`

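Redacts a memory version. A redacted version can still be retrieved, but its `content`, `path`, `content_size_bytes`, and `content_sha256` fields are `null`.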

### Path parameters

- `memory_store_id: string`

  The ID of the memory store that holds the version (`memstore_...`).

- `memory_version_id: string`

  The ID of the memory version to redact (`memver_...`).

### Headers

- `"anthropic-version": optional string`

  The version of the Claude API you want to use.

  Read more in the [versioning and version history documentation](https://platform.claude.com/docs/en/api/versioning?sdk=http).

- `"anthropic-beta": optional array of AnthropicBeta`

  This endpoint is in beta: requests must send `managed-agents-2026-04-01` in this header.

  - `string`

  - `"computer-use-2024-10-22"`

  - `"computer-use-2025-01-24"`

  - `"output-128k-2025-02-19"`

  - `"mcp-client-2025-04-04"`

  - `"mcp-client-2025-11-20"`

  - `"dev-full-thinking-2025-05-14"`

  - `"interleaved-thinking-2025-05-14"`

  - `"code-execution-2025-05-22"`

  - `"context-1m-2025-08-07"`

  - `"context-management-2025-06-27"`

  - `"model-context-window-exceeded-2025-08-26"`

  - `"fast-mode-2026-02-01"`

  - `"output-300k-2026-03-24"`

  - `"user-profiles-2026-03-24"`

  - `"user-profiles-2026-08-18"`

  - `"user-profiles-2026-09-04"`

  - `"advisor-tool-2026-03-01"`

  - `"managed-agents-2026-04-01"`

  - `"dreaming-2026-04-21"`

  - `"thinking-token-count-2026-05-13"`

  - `"server-side-fallback-2026-06-01"`

  - `"server-side-fallback-2026-07-01"`

  - `"fallback-credit-2026-06-01"`

  - `"fallback-credit-2026-07-01"`

  - `"agent-memory-2026-07-22"`

  - `"mid-conversation-tool-changes-2026-07-01"`

  - `"compact-2026-01-12"`

  - `"computer-use-2025-11-24"`

  - `"mcp-tunnels-2026-06-22"`

  - `"structured-outputs-2025-11-13"`

  - `"task-budgets-2026-03-13"`

  - `"thinking-display-updates-2026-08-18"`

  - `"mid-conversation-output-config-2026-07-01"`

  - `"thinking-binding-controls-2026-08-01"`

  - `"mid-conversation-system-clear-at-2026-08-21"`

  - `"compact-2026-09-04"`

  - `"inline-tools-2026-09-15"`

  - `"mcp-client-2026-09-15"`

  - `"ce-plugins-2026-09-01"`

  - `"spend-limit-reads-2026-09-26"`

  - `"telemetry-destinations-2026-08-11"`

  - `"webhooks-2026-10-07"`

  - `"admin-user-sign-out-2026-10-08"`

  - `"message-threads-2026-08-12"`

  - `"analytics-usage-cost-2026-08-24"`

  - `"experimental-claude-tag-2026-10-21"`

  - `"admin-ip-allowlist-2026-10-22"`

  - `"ce-claude-code-managed-settings-2026-10-06"`

  - `"ce-connectors-2026-09-16"`

  - `"ce-project-tags-2026-10-09"`

  - `"efs-2026-10-01"`

  - `"google-managed-data-controls-2026-09-01"`

  - `"mcp-client-2026-11-21"`

  - `"platform-efs-attestation-2026-11-05"`

  - `"resumption-2026-10-08"`

  - `"thinking-display-titles-2026-12-01"`

  - `"user-profiles-billing-2026-10-01"`

### Returns

- `BetaManagedAgentsBedrockMemoryVersion object`

  One entry in a memory's history on Amazon Bedrock, recording a single change and who made it.

  Every change to a memory adds one version, whether it came through the API or through a memory tool. Retrieving a redacted version succeeds, with `content`, `path`, `content_size_bytes`, and `content_sha256` set to `null`. Check `redacted_at` to find out whether a version was redacted.

  - `type: "memory_version"`

  - `id: string`

    Unique identifier for this version (a `memver_...` value).

    pattern: ^memver_(local_)?[0-9A-Za-z]{24}$

  - `content: string or null`

    The memory's UTF-8 text content as of this version. `null` when `view=basic`, when `operation` is `deleted`, or when redacted.

  - `content_sha256: string or null`

    Lowercase hex SHA-256 digest of `content` as of this version (64 characters). `null` when `operation` is `deleted` or when redacted.

  - `content_size_bytes: number or null`

    Size of `content` in bytes as of this version. `null` when `operation` is `deleted` or when redacted.

    format: int32

  - `created_at: string`

    When this version was written.

    format: date-time

  - `created_by: BetaManagedAgentsBedrockMemoryActor`

    Who made this change to the memory. Redacting the version doesn't change this field.

    - `BetaManagedAgentsBedrockSessionActor object`

      A write that an agent made through a memory tool.

      - `type: "session_actor"`

      - `session_id: string`

        ID of the session (`sesn_...`).

      - `session_thread_id: string`

        ID of the thread whose agent made the call (`sthr_...`).

        pattern: ^sthr_(local_)?01[1-9A-HJ-NP-Za-km-z]{22}$

      - `tool_use_id: string`

        The `id` of the call's `agent.tool_use` event (`sevt_...`).

        pattern: ^sevt_(local_)?01[1-9A-HJ-NP-Za-km-z]{22}$

    - `BetaManagedAgentsPersonActor object`

      A person who signed in through an identity provider.

      - `type: "person_actor"`

      - `issuer: string`

        The person's identity provider.

        maxLength: 512

      - `subject: string`

        The person's subject at that identity provider.

        maxLength: 1024

    - `BetaManagedAgentsRoleActor object`

      An IAM role.

      - `type: "role_actor"`

      - `arn: string`

        The IAM role's ARN.

        maxLength: 768

      - `role_id: string`

        The IAM role's unique ID.

        maxLength: 128

    - `BetaManagedAgentsIAMUserActor object`

      An IAM user.

      - `type: "iam_user_actor"`

      - `arn: string`

        The IAM user's ARN at the time of the request. Renaming the user changes its ARN but not its ID.

        maxLength: 768

      - `iam_user_id: string`

        The IAM user's unique ID.

        maxLength: 128

    - `BetaManagedAgentsRootUserActor object`

      The root user of an AWS account.

      - `type: "root_user_actor"`

      - `arn: string`

        The root user's ARN.

        maxLength: 768

  - `memory_id: string`

    The ID of the memory that this version belongs to (`mem_...`). It stays valid as a filter after the memory is deleted.

    pattern: ^mem_(local_)?[0-9A-Za-z]{24}$

  - `memory_store_id: string`

    ID of the memory store this version belongs to (a `memstore_...` value).

    pattern: ^memstore_(local_)?[0-9A-Za-z]{24}$

  - `operation: BetaManagedAgentsMemoryVersionOperation`

    The kind of change this version records: `created`, `modified`, or `deleted`.

    - `"created"`

      The memory was created. This is the first version in any memory's lineage.

    - `"modified"`

      The memory's `content`, `path`, or both were changed via update. Writes the agent makes through the filesystem mount also appear as `modified`.

    - `"deleted"`

      The memory was deleted. The `content`, `content_size_bytes`, and `content_sha256` fields are `null` on this version. The preceding version, while it is retained, records the deleted content's size and hash.

  - `path: string or null`

    The memory's path at the time of this write. `null` when redacted.

  - `redacted_at: string or null`

    When the version was redacted, or `null` if it hasn't been.

    format: date-time

  - `redacted_by: BetaManagedAgentsCallerIdentity or null`

    The caller that redacted this version, or `null` if it has not been redacted. This is never a session, because no memory tool redacts.

    - `BetaManagedAgentsPersonActor object`

      A person who signed in through an identity provider.

    - `BetaManagedAgentsRoleActor object`

      An IAM role.

    - `BetaManagedAgentsIAMUserActor object`

      An IAM user.

    - `BetaManagedAgentsRootUserActor object`

      The root user of an AWS account.

### Example

```bash
# The x-amz-security-token header is needed only with temporary AWS credentials.
curl "https://bedrock.$AWS_REGION.amazonaws.com/anthropic/v1/memory_stores/$MEMORY_STORE_ID/memory_versions/$MEMORY_VERSION_ID/redact" \
    -X POST \
    -H 'anthropic-version: 2026-10-21' \
    -H 'anthropic-beta: managed-agents-2026-04-01' \
    --aws-sigv4 "aws:amz:$AWS_REGION:bedrock" \
    --user "$AWS_ACCESS_KEY_ID:$AWS_SECRET_ACCESS_KEY" \
    -H "x-amz-security-token: $AWS_SESSION_TOKEN"
```

#### Response (200)

```json
{
  "id": "memver_011CZkZBJq5dWxk9fVLNcPht",
  "content": null,
  "content_sha256": "ba7936d94c84d948a2232088f78228f175df6a8353b2d5bc9228eee5794a0024",
  "content_size_bytes": 28,
  "created_at": "2026-03-15T10:00:00Z",
  "created_by": {
    "session_id": "sesn_011CZkZAtmR3yMPDzynEDxu7",
    "session_thread_id": "sthr_011CZkZVWa6oJjw1rgXZpnBt",
    "tool_use_id": "sevt_011CZkZHLu7fYzm1hXNPeRjv",
    "type": "session_actor"
  },
  "memory_id": "mem_011CZkZ9X2dpNyB6YbtxvB6e",
  "memory_store_id": "memstore_01Wf3kQ8tZxB2mVr7HcJ4aNd",
  "operation": "created",
  "path": "/preferences/formatting.md",
  "redacted_at": null,
  "redacted_by": null,
  "type": "memory_version"
}
```
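
Since retrieving a redacted version still succeeds, one way to confirm a redaction is to fetch the version again and check its fields. The sketch below assumes `jq` is installed. The names `bedrock_request` and `redact_and_confirm` are hypothetical.

```bash
# Hypothetical wrapper: send a signed request with the required headers.
bedrock_request() {
  curl -sS --fail "$@" \
      -H 'anthropic-version: 2026-10-21' \
      -H 'anthropic-beta: managed-agents-2026-04-01' \
      --aws-sigv4 "aws:amz:$AWS_REGION:bedrock" \
      --user "$AWS_ACCESS_KEY_ID:$AWS_SECRET_ACCESS_KEY" \
      -H "x-amz-security-token: $AWS_SESSION_TOKEN"
}

# Hypothetical helper: redact a version, then exit 0 only if it reads back redacted.
redact_and_confirm() {
  local url="https://bedrock.$AWS_REGION.amazonaws.com/anthropic/v1/memory_stores/$MEMORY_STORE_ID/memory_versions/$1"

  bedrock_request -X POST "$url/redact" > /dev/null || return 1

  # jq -e exits nonzero when the expression is false or there is no input.
  bedrock_request "$url" | jq -e '
    .redacted_at != null
    and ([.content, .path, .content_size_bytes, .content_sha256] | all(. == null))
  ' > /dev/null
}

# Usage:
#   redact_and_confirm "$MEMORY_VERSION_ID" && echo "redacted"
```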

## Domain types

### Beta Managed Agents Bedrock Memory Actor

- `BetaManagedAgentsBedrockMemoryActor = BetaManagedAgentsBedrockSessionActor or BetaManagedAgentsPersonActor or BetaManagedAgentsRoleActor or 2 more`

  Who wrote a memory version. A write through a memory tool is attributed to a `session_actor`. A write through the API is attributed to the caller, with the same fields that `created_by` has on a memory store. Treat an unrecognized `type` as an unknown writer.

  - `BetaManagedAgentsBedrockSessionActor object`

    A write that an agent made through a memory tool.

    - `type: "session_actor"`

    - `session_id: string`

      ID of the session (`sesn_...`).

    - `session_thread_id: string`

      ID of the thread whose agent made the call (`sthr_...`).

      pattern: ^sthr_(local_)?01[1-9A-HJ-NP-Za-km-z]{22}$

    - `tool_use_id: string`

      The `id` of the call's `agent.tool_use` event (`sevt_...`).

      pattern: ^sevt_(local_)?01[1-9A-HJ-NP-Za-km-z]{22}$

  - `BetaManagedAgentsPersonActor object`

    A person who signed in through an identity provider.

    - `type: "person_actor"`

    - `issuer: string`

      The person's identity provider.

      maxLength: 512

    - `subject: string`

      The person's subject at that identity provider.

      maxLength: 1024

  - `BetaManagedAgentsRoleActor object`

    An IAM role.

    - `type: "role_actor"`

    - `arn: string`

      The IAM role's ARN.

      maxLength: 768

    - `role_id: string`

      The IAM role's unique ID.

      maxLength: 128

  - `BetaManagedAgentsIAMUserActor object`

    An IAM user.

    - `type: "iam_user_actor"`

    - `arn: string`

      The IAM user's ARN at the time of the request. Renaming the user changes its ARN but not its ID.

      maxLength: 768

    - `iam_user_id: string`

      The IAM user's unique ID.

      maxLength: 128

  - `BetaManagedAgentsRootUserActor object`

    The root user of an AWS account.

    - `type: "root_user_actor"`

    - `arn: string`

      The root user's ARN.

      maxLength: 768
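
A client can branch on `type` to label the writer and fall back to an unknown writer for any value it doesn't recognize. The sketch below assumes `jq` is installed; the function name `describe_writer` and the output wording are hypothetical.

```bash
# Hypothetical helper: read one memory version on stdin and describe its writer.
# The output wording is chosen for this sketch. Assumption: jq is available.
describe_writer() {
  # The final branch handles actor types this script does not recognize.
  jq -r '
    .created_by
    | if .type == "session_actor" then "session \(.session_id)"
      elif .type == "person_actor" then "person \(.subject) at \(.issuer)"
      elif .type == "role_actor" then "role \(.role_id)"
      elif .type == "iam_user_actor" then "IAM user \(.iam_user_id)"
      elif .type == "root_user_actor" then "root user \(.arn)"
      else "unknown writer"
      end
  '
}

# Usage, with a retrieved version saved to a file:
#   describe_writer < version.json
```

The sketch identifies IAM users by `iam_user_id` rather than `arn`, so a label stays the same if the user is renamed.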

### Beta Managed Agents Bedrock Memory Version

- `BetaManagedAgentsBedrockMemoryVersion object`

  One entry in a memory's history on Amazon Bedrock, recording a single change and who made it.

  Every change to a memory adds one version, whether it came through the API or through a memory tool. Retrieving a redacted version succeeds, with `content`, `path`, `content_size_bytes`, and `content_sha256` set to `null`. Check `redacted_at` to find out whether a version was redacted.

  - `type: "memory_version"`

  - `id: string`

    Unique identifier for this version (a `memver_...` value).

    pattern: ^memver_(local_)?[0-9A-Za-z]{24}$

  - `content: string or null`

    The memory's UTF-8 text content as of this version. `null` when `view=basic`, when `operation` is `deleted`, or when redacted.

  - `content_sha256: string or null`

    Lowercase hex SHA-256 digest of `content` as of this version (64 characters). `null` when `operation` is `deleted` or when the version is redacted.

  - `content_size_bytes: number or null`

    Size of `content` in bytes as of this version. `null` when `operation` is `deleted` or when the version is redacted.

    format: int32

  - `created_at: string`

    When this version was written.

    format: date-time

  - `created_by: BetaManagedAgentsBedrockMemoryActor`

    Who made this change to the memory. Redacting the version doesn't change this field.

    - `BetaManagedAgentsBedrockSessionActor object`

      A write that an agent made through a memory tool.

      - `type: "session_actor"`

      - `session_id: string`

        ID of the session (`sesn_...`).

      - `session_thread_id: string`

        ID of the thread whose agent made the call (`sthr_...`).

        pattern: ^sthr_(local_)?01[1-9A-HJ-NP-Za-km-z]{22}$

      - `tool_use_id: string`

        The `id` of the call's `agent.tool_use` event (`sevt_...`).

        pattern: ^sevt_(local_)?01[1-9A-HJ-NP-Za-km-z]{22}$

    - `BetaManagedAgentsPersonActor object`

      A person who signed in through an identity provider.

      - `type: "person_actor"`

      - `issuer: string`

        The person's identity provider.

        maxLength: 512

      - `subject: string`

        The person's subject identifier at that identity provider.

        maxLength: 1024

    - `BetaManagedAgentsRoleActor object`

      An IAM role.

      - `type: "role_actor"`

      - `arn: string`

        The IAM role's ARN.

        maxLength: 768

      - `role_id: string`

        The IAM role's unique ID.

        maxLength: 128

    - `BetaManagedAgentsIAMUserActor object`

      An IAM user.

      - `type: "iam_user_actor"`

      - `arn: string`

        The IAM user's ARN at the time of the request. Renaming the user changes its ARN but not its ID.

        maxLength: 768

      - `iam_user_id: string`

        The IAM user's unique ID.

        maxLength: 128

    - `BetaManagedAgentsRootUserActor object`

      The root user of an AWS account.

      - `type: "root_user_actor"`

      - `arn: string`

        The root user's ARN.

        maxLength: 768

  - `memory_id: string`

    The ID of the memory that this version belongs to (`mem_...`). It stays valid as the `memory_id` filter when listing versions, even after the memory is deleted.

    pattern: ^mem_(local_)?[0-9A-Za-z]{24}$

  - `memory_store_id: string`

    ID of the memory store this version belongs to (a `memstore_...` value).

    pattern: ^memstore_(local_)?[0-9A-Za-z]{24}$

  - `operation: BetaManagedAgentsMemoryVersionOperation`

    The kind of change this version records: `created`, `modified`, or `deleted`.

    - `"created"`

      The memory was created. This is the first version in every memory's lineage.

    - `"modified"`

      The memory's `content`, `path`, or both were changed by an update. Writes that the agent makes through the filesystem mount also appear as `modified`.

    - `"deleted"`

      The memory was deleted. The `content`, `content_size_bytes`, and `content_sha256` fields are `null` on this version. The preceding version, while it is retained, records the deleted content's size and hash.

  - `path: string or null`

    The memory's path at the time of this write. `null` when the version is redacted.

  - `redacted_at: string or null`

    When the version was redacted, or `null` if it hasn't been.

    format: date-time

  - `redacted_by: BetaManagedAgentsCallerIdentity or null`

    The caller that redacted this version, or `null` if it has not been redacted. The caller is never a session, because no memory tool redacts versions.

    - `BetaManagedAgentsPersonActor object`

      A person who signed in through an identity provider.

    - `BetaManagedAgentsRoleActor object`

      An IAM role.

    - `BetaManagedAgentsIAMUserActor object`

      An IAM user.

    - `BetaManagedAgentsRootUserActor object`

      The root user of an AWS account.
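
A `null` value in `content` has three possible causes: redaction, deletion, or `view=basic`. The following is a minimal sketch of telling them apart and of checking returned content against its size and digest. The helpers `content_status` and `content_matches`, their return values, and the sample version are hypothetical. The sketch assumes that `content_size_bytes` and `content_sha256` are computed over the UTF-8 encoding of `content`.

```python
import hashlib


def content_status(version: dict) -> str:
    """Hypothetical helper: explain whether `content` is present, and if not, why."""
    # `redacted_at` is the field to check for redaction, so test it first.
    if version["redacted_at"] is not None:
        return "redacted"
    if version["operation"] == "deleted":
        return "deleted"
    # The only remaining listed cause of a null `content` is `view=basic`.
    if version["content"] is None:
        return "omitted_by_view"
    return "available"


def content_matches(version: dict) -> bool:
    """Hypothetical helper: compare `content` with its reported size and digest."""
    if content_status(version) != "available":
        raise ValueError("this version has no content to check")
    # Assumption: size and digest are taken over the UTF-8 bytes of `content`.
    data = version["content"].encode("utf-8")
    return (
        len(data) == version["content_size_bytes"]
        and hashlib.sha256(data).hexdigest() == version["content_sha256"]
    )


# Placeholder version, trimmed to the fields used above.
sample = {
    "operation": "created",
    "content": "hello",
    "content_size_bytes": 5,
    "content_sha256": "2cf24dba5fb0a30e26e83b2ac5b9e29e1b161e5c1fa7425e73043362938b9824",
    "redacted_at": None,
}

print(content_status(sample))   # available
print(content_matches(sample))  # True
```

An empty string counts as available content, which is why the check compares against `None` instead of testing truthiness.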

### Beta Managed Agents Bedrock Session Actor

- `BetaManagedAgentsBedrockSessionActor object`

  A write that an agent made through a memory tool.

  - `type: "session_actor"`

  - `session_id: string`

    ID of the session (`sesn_...`).

  - `session_thread_id: string`

    ID of the thread whose agent made the call (`sthr_...`).

    pattern: ^sthr_(local_)?01[1-9A-HJ-NP-Za-km-z]{22}$

  - `tool_use_id: string`

    The `id` of the call's `agent.tool_use` event (`sevt_...`).

    pattern: ^sevt_(local_)?01[1-9A-HJ-NP-Za-km-z]{22}$
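
The patterns above can be used to sanity-check a session actor on the client side. The following is a minimal sketch: the regular expressions are copied from the field definitions, while the `invalid_fields` helper and the sample IDs are hypothetical. `session_id` has no listed pattern, so the sketch assumes that checking its `sesn_` prefix is enough.

```python
import re

# Patterns from the field definitions; fullmatch() takes the place of ^ and $.
PATTERNS = {
    "session_thread_id": re.compile(r"sthr_(local_)?01[1-9A-HJ-NP-Za-km-z]{22}"),
    "tool_use_id": re.compile(r"sevt_(local_)?01[1-9A-HJ-NP-Za-km-z]{22}"),
}


def invalid_fields(actor: dict) -> list:
    """Hypothetical helper: return the names of fields that look malformed."""
    bad = []
    if actor.get("type") != "session_actor":
        bad.append("type")
    # Assumption: only the prefix is checked, since no pattern is listed.
    if not actor.get("session_id", "").startswith("sesn_"):
        bad.append("session_id")
    for name, pattern in PATTERNS.items():
        if pattern.fullmatch(actor.get(name, "")) is None:
            bad.append(name)
    return bad


# Placeholder IDs, built only to exercise the patterns.
actor = {
    "type": "session_actor",
    "session_id": "sesn_example",
    "session_thread_id": "sthr_01" + "A" * 22,
    "tool_use_id": "sevt_01" + "0" * 22,  # "0" is outside the character class
}

print(invalid_fields(actor))  # ['tool_use_id']
```

The 22-character suffix excludes `0`, `I`, `O`, and `l`. In Python, `$` also matches just before a trailing newline, so `fullmatch` is the stricter check.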