---
title: Memory Versions
url: https://platform.claude.com/docs/en/api/beta/memory_stores/memory_versions
---

# Memory Versions

See the [Amazon Bedrock version](/docs/en/api/http/beta/bedrock/memory_stores/memory_versions.md) of this page.

## List Memory Versions

**GET** `/v1/memory_stores/{memory_store_id}/memory_versions`

Lists the version history of a memory store, newest first, one page at a time.

### Path parameters

- `memory_store_id: string`

  The ID of the memory store whose version history to list (`memstore_...`).

### Query parameters

- `api_key_id: optional string`

  Return only versions written with the API key that has this ID.

- `"created_at[gte]": optional string`

  Return versions created at or after this time (inclusive).

  format: date-time

- `"created_at[lte]": optional string`

  Return versions created at or before this time (inclusive).

  format: date-time

- `limit: optional number`

  The maximum number of versions to return per page, from 1 to 100. Defaults to 20.

  With `view=full`, a page holds at most 20 versions.

  format: int32, maximum: 100

- `memory_id: optional string`

  Return only versions of the memory with this ID (`mem_...`).

  The filter still works after the memory is deleted. While that memory's versions are retained, the results include the version whose `operation` is `deleted`.

- `operation: optional BetaManagedAgentsMemoryVersionOperation`

  Return only versions that record this kind of change.

  - `"created"`

    The memory was created. This is the first version in the memory's lineage.

  - `"modified"`

    The memory's `content`, `path`, or both were changed via update. Writes the agent makes through the filesystem mount also appear as `modified`.

  - `"deleted"`

    The memory was deleted. The `content`, `content_size_bytes`, and `content_sha256` fields are `null` on this version. The preceding version, while it is retained, records the deleted content's size and hash.

- `page: optional string`

  The `next_page` value from a previous response, to get the next page. Omit it to get the first page.

- `service_account_id: optional string`

  Return only versions written by the service account with this ID (`svac_...`).

- `session_id: optional string`

  Return only versions written by the session with this ID.

- `view: optional BetaManagedAgentsMemoryView`

  Whether a `memory` or `memory_version` in the response includes its `content`. Defaults to `full` on retrieve operations and to `basic` on list, create, and update operations.

  With `full`, list operations return at most 20 items per page.

  - `"basic"`

    Return the object with `content` set to `null`. The `content_size_bytes` and `content_sha256` fields remain populated (except on deleted or redacted versions), so sync clients can diff without fetching content.

  - `"full"`

    Return the object with `content` populated. On list endpoints, `view=full` caps `limit` at 20.
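
The bracketed `created_at` parameter names need care on the command line. The sketch below combines them with `operation` to list one kind of change inside a time window. The helper name `list_versions_in_window` is hypothetical.

```bash
# Hypothetical helper: list versions of one kind written inside a time window.
# Usage: list_versions_in_window STORE_ID OPERATION SINCE UNTIL
list_versions_in_window() {
  # -G sends the --data-urlencode pairs as the query string of a GET request.
  # The quotes keep the shell from treating the brackets in created_at[gte]
  # and created_at[lte] as patterns.
  curl -sS -G "https://api.anthropic.com/v1/memory_stores/$1/memory_versions" \
    --data-urlencode "operation=$2" \
    --data-urlencode "created_at[gte]=$3" \
    --data-urlencode "created_at[lte]=$4" \
    -H 'anthropic-version: 2026-10-21' \
    -H 'anthropic-beta: agent-memory-2026-07-22' \
    -H "Authorization: Bearer $ANTHROPIC_API_KEY"
}
```

For example, `list_versions_in_window "$MEMORY_STORE_ID" deleted 2026-03-01T00:00:00Z 2026-03-31T23:59:59Z` requests the first page of deletions in that range. Both bounds are inclusive.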

### Headers

- `"anthropic-version": optional string`

  The version of the Claude API you want to use.

  Read more about [versioning and our version history](https://platform.claude.com/docs/en/api/versioning?sdk=http).

- `"anthropic-beta": optional array of AnthropicBeta`

  This endpoint is in beta: requests must send `agent-memory-2026-07-22` or `managed-agents-2026-04-01` in this header.

  - `string`

  - `"computer-use-2024-10-22"`

  - `"computer-use-2025-01-24"`

  - `"output-128k-2025-02-19"`

  - `"mcp-client-2025-04-04"`

  - `"mcp-client-2025-11-20"`

  - `"dev-full-thinking-2025-05-14"`

  - `"interleaved-thinking-2025-05-14"`

  - `"code-execution-2025-05-22"`

  - `"context-1m-2025-08-07"`

  - `"context-management-2025-06-27"`

  - `"model-context-window-exceeded-2025-08-26"`

  - `"fast-mode-2026-02-01"`

  - `"output-300k-2026-03-24"`

  - `"user-profiles-2026-03-24"`

  - `"user-profiles-2026-08-18"`

  - `"user-profiles-2026-09-04"`

  - `"advisor-tool-2026-03-01"`

  - `"managed-agents-2026-04-01"`

  - `"dreaming-2026-04-21"`

  - `"thinking-token-count-2026-05-13"`

  - `"server-side-fallback-2026-06-01"`

  - `"server-side-fallback-2026-07-01"`

  - `"fallback-credit-2026-06-01"`

  - `"fallback-credit-2026-07-01"`

  - `"agent-memory-2026-07-22"`

  - `"mid-conversation-tool-changes-2026-07-01"`

  - `"compact-2026-01-12"`

  - `"computer-use-2025-11-24"`

  - `"mcp-tunnels-2026-06-22"`

  - `"structured-outputs-2025-11-13"`

  - `"task-budgets-2026-03-13"`

  - `"thinking-display-updates-2026-08-18"`

  - `"mid-conversation-output-config-2026-07-01"`

  - `"thinking-binding-controls-2026-08-01"`

  - `"mid-conversation-system-clear-at-2026-08-21"`

  - `"compact-2026-09-04"`

  - `"inline-tools-2026-09-15"`

  - `"mcp-client-2026-09-15"`

  - `"ce-plugins-2026-09-01"`

  - `"spend-limit-reads-2026-09-26"`

  - `"telemetry-destinations-2026-08-11"`

  - `"webhooks-2026-10-07"`

  - `"admin-user-sign-out-2026-10-08"`

  - `"message-threads-2026-08-12"`

  - `"analytics-usage-cost-2026-08-24"`

  - `"experimental-claude-tag-2026-10-21"`

  - `"admin-ip-allowlist-2026-10-22"`

  - `"ce-claude-code-managed-settings-2026-10-06"`

  - `"ce-connectors-2026-09-16"`

  - `"ce-project-tags-2026-10-09"`

  - `"efs-2026-10-01"`

  - `"google-managed-data-controls-2026-09-01"`

  - `"mcp-client-2026-11-21"`

  - `"platform-efs-attestation-2026-11-05"`

  - `"resumption-2026-10-08"`

  - `"thinking-display-titles-2026-12-01"`

  - `"user-profiles-billing-2026-10-01"`

- `"anthropic-workspace-id": optional string`

  Optional header to select the Workspace for this request. The value is a Workspace ID (for example, `wrkspc_011CZkZaBF1tNoB5wlCeusgy`).

  Only needed for credentials that can act on more than one Workspace. A credential that belongs to a specific Workspace may omit it; if sent, it must match that Workspace.
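
One way to apply these header rules is a small wrapper that always sends the beta header and adds the Workspace header only when a Workspace is configured. This is a minimal sketch: the function name `memory_api` and the variable `ANTHROPIC_WORKSPACE_ID` are hypothetical names chosen for illustration.

```bash
# Hypothetical wrapper. Usage: memory_api PATH [extra curl arguments...]
memory_api() {
  local api_path="$1"
  shift
  # ANTHROPIC_WORKSPACE_ID is an assumed variable name. Send the header only
  # when it is set, since single-Workspace credentials may omit it.
  if [ -n "${ANTHROPIC_WORKSPACE_ID:-}" ]; then
    set -- -H "anthropic-workspace-id: $ANTHROPIC_WORKSPACE_ID" "$@"
  fi
  # The beta header is required on every request to this endpoint.
  curl -sS "https://api.anthropic.com$api_path" \
    -H 'anthropic-version: 2026-10-21' \
    -H 'anthropic-beta: agent-memory-2026-07-22' \
    -H "Authorization: Bearer $ANTHROPIC_API_KEY" \
    "$@"
}
```

For example, `memory_api "/v1/memory_stores/$MEMORY_STORE_ID/memory_versions"` lists the first page of versions.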

### Returns

- `data: optional array of BetaManagedAgentsMemoryVersion`

  One page of `memory_version` objects, ordered by `created_at` descending (newest first), with `id` as the tiebreaker.

  - `type: "memory_version"`

  - `id: string`

    Unique identifier for this version (a `memver_...` value).

  - `created_at: string`

    When this version was written, in RFC 3339 format.

    format: date-time

  - `memory_id: string`

    The ID of the memory that this version belongs to (`mem_...`).

    The ID stays valid after the memory is deleted. Pass it as `memory_id` to [List Memory Versions](https://platform.claude.com/docs/en/api/beta/memory_stores/memory_versions/list?sdk=http) to get the memory's retained versions, including its `deleted` version while the lineage is retained.

  - `memory_store_id: string`

    ID of the memory store this version belongs to (a `memstore_...` value).

  - `operation: BetaManagedAgentsMemoryVersionOperation`

    The kind of mutation this version records: `created`, `modified`, or `deleted`.

    - `"created"`

      The memory was created. This is the first version in the memory's lineage.

    - `"modified"`

      The memory's `content`, `path`, or both were changed via update. Writes the agent makes through the filesystem mount also appear as `modified`.

    - `"deleted"`

      The memory was deleted. The `content`, `content_size_bytes`, and `content_sha256` fields are `null` on this version. The preceding version, while it is retained, records the deleted content's size and hash.

  - `content: optional string or null`

    The memory's UTF-8 text content as of this version. `null` when `view=basic`, when `operation` is `deleted`, or when `redacted_at` is set.

  - `content_sha256: optional string or null`

    Lowercase hex SHA-256 digest of `content` as of this version (64 characters). `null` when `redacted_at` is set or `operation` is `deleted`. Populated regardless of `view` otherwise.

  - `content_size_bytes: optional number or null`

    Size of `content` in bytes as of this version. `null` when `redacted_at` is set or `operation` is `deleted`. Populated regardless of `view` otherwise.

    format: int32

  - `created_by: optional BetaManagedAgentsActor`

    Who made this change to the memory, or `null` if the author wasn't recorded.

    Redacting the version doesn't change this field. A `session_actor` here is an agent that wrote through the store's mounted filesystem at `/mnt/memory/`. The version doesn't record the API key that created that session, so `created_by` identifies who made the change, not who is ultimately responsible for it.

    You can [retrieve the session](https://platform.claude.com/docs/en/api/beta/sessions/retrieve?sdk=http) to learn more about where the change came from.

    - `BetaManagedAgentsSessionActor object`

      An agent acting during a session, for example through the session's mounted filesystem. It names the session itself, not the user or API key that started the session.

      - `type: "session_actor"`

      - `session_id: string`

        ID of the session (a `sesn_...` value). Look up the session via [Retrieve a session](https://platform.claude.com/docs/en/api/beta/sessions/retrieve?sdk=http) for further provenance.

        minLength: 1

    - `BetaManagedAgentsAPIActor object`

      A direct caller of the public API, identified by the API key that authenticated the request.

      - `type: "api_actor"`

      - `api_key_id: string`

        ID of the API key (an `apikey_...` value). This identifies the key, not the secret.

        minLength: 1

    - `BetaManagedAgentsUserActor object`

      A human user, for example acting through the Anthropic Console.

      - `type: "user_actor"`

      - `user_id: string`

        ID of the user (a `user_...` value).

        minLength: 1

    - `BetaManagedAgentsServiceAccountActor object`

      A workload authenticated as a service account, for example via Workload Identity Federation.

      - `type: "service_account_actor"`

      - `service_account_id: string`

        ID of the service account (a `svac_...` value).

        minLength: 1

  - `path: optional string or null`

    The memory's path at the time of this write. `null` if and only if `redacted_at` is set.

  - `redacted_at: optional string or null`

    When the version was redacted, in RFC 3339 format, or `null` if it hasn't been redacted.

    When set, `content`, `path`, `content_size_bytes`, and `content_sha256` are `null`.

    See the [memory guide](https://platform.claude.com/docs/en/managed-agents/memory?sdk=http#redact-a-version) to learn more about redaction.

    format: date-time

  - `redacted_by: optional BetaManagedAgentsActor`

    Who redacted this version, or `null` if it has not been redacted. In practice, this is always an `api_actor`, `user_actor`, or `service_account_actor`, because agents cannot redact versions.

- `next_page: optional string or null`

  The value to pass as `page` to get the next page, or `null` if there are no more results.
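
To walk a store's whole history, feed each `next_page` value back as `page` until it comes back `null`. The sketch below shows that loop. The helper name `list_all_version_pages` is hypothetical, and it extracts the cursor with `sed` on the assumption that the cursor contains no JSON escape sequences; a JSON parser is the safer choice in production.

```bash
# Hypothetical helper: print every page of a store's version history.
# Usage: list_all_version_pages STORE_ID
list_all_version_pages() {
  local store_id="$1" page="" body
  while :; do
    # Omit `page` on the first request; send the cursor on later requests.
    if [ -n "$page" ]; then
      set -- --data-urlencode "page=$page"
    else
      set --
    fi
    # -f makes curl exit non-zero on HTTP errors, which stops the loop.
    body=$(curl -sSf -G \
      "https://api.anthropic.com/v1/memory_stores/$store_id/memory_versions" \
      --data-urlencode 'limit=100' "$@" \
      -H 'anthropic-version: 2026-10-21' \
      -H 'anthropic-beta: agent-memory-2026-07-22' \
      -H "Authorization: Bearer $ANTHROPIC_API_KEY") || return 1
    printf '%s\n' "$body"
    # Assumption: the cursor has no JSON escapes. A null or absent
    # next_page does not match the pattern and leaves `page` empty.
    page=$(printf '%s\n' "$body" |
      sed -n 's/.*"next_page"[[:space:]]*:[[:space:]]*"\([^"]*\)".*/\1/p')
    [ -n "$page" ] || break
  done
}
```

The cursor goes through `--data-urlencode` because it can contain reserved characters such as `=`. The default `basic` view is used so that `limit=100` is not capped at 20.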

### Example

```bash
curl https://api.anthropic.com/v1/memory_stores/$MEMORY_STORE_ID/memory_versions \
    -H 'anthropic-version: 2026-10-21' \
    -H 'anthropic-beta: agent-memory-2026-07-22' \
    -H "Authorization: Bearer $ANTHROPIC_API_KEY"
```

#### Response (200)

```json
{
  "data": [
    {
      "id": "memver_011CZkZBJq5dWxk9fVLNcPht",
      "created_at": "2026-03-15T10:00:00Z",
      "memory_id": "mem_011CZkZ9X2dpNyB6YbtxvB6e",
      "memory_store_id": "memstore_01Wf3kQ8tZxB2mVr7HcJ4aNd",
      "operation": "created",
      "type": "memory_version",
      "content": null,
      "content_sha256": "ba7936d94c84d948a2232088f78228f175df6a8353b2d5bc9228eee5794a0024",
      "content_size_bytes": 28,
      "created_by": {
        "session_id": "sesn_011CZkZAtmR3yMPDzynEDxu7",
        "type": "session_actor"
      },
      "path": "/preferences/formatting.md",
      "redacted_at": null,
      "redacted_by": {
        "session_id": "x",
        "type": "session_actor"
      }
    }
  ],
  "next_page": "page_MjAyNS0wNS0xNFQwMDowMDowMFo="
}
```
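
Because the `memory_id` filter keeps working after deletion and results are newest first, the last content of a deleted memory can usually be read from the version just before the `deleted` one. A minimal sketch, assuming that preceding version is still retained and not redacted; the helper name `last_two_versions` is hypothetical.

```bash
# Hypothetical helper: fetch the two newest versions of one memory, with content.
# Usage: last_two_versions STORE_ID MEMORY_ID
# For a deleted memory, data[0] should be the `deleted` version (content null)
# and data[1] the preceding version, assuming it is retained and not redacted.
last_two_versions() {
  curl -sS -G "https://api.anthropic.com/v1/memory_stores/$1/memory_versions" \
    --data-urlencode "memory_id=$2" \
    --data-urlencode 'limit=2' \
    --data-urlencode 'view=full' \
    -H 'anthropic-version: 2026-10-21' \
    -H 'anthropic-beta: agent-memory-2026-07-22' \
    -H "Authorization: Bearer $ANTHROPIC_API_KEY"
}
```

If `jq` is installed, piping the output to `jq -r '.data[1].content'` prints that earlier content. Check that `data[0].operation` is `deleted` before relying on it.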

### Example (Claude Platform on AWS)

```bash
curl https://aws-external-anthropic.$AWS_REGION.api.aws/v1/memory_stores/$MEMORY_STORE_ID/memory_versions \
    -H 'anthropic-version: 2026-10-21' \
    -H 'anthropic-beta: agent-memory-2026-07-22' \
    --aws-sigv4 "aws:amz:$AWS_REGION:aws-external-anthropic" \
    --user "$AWS_ACCESS_KEY_ID:$AWS_SECRET_ACCESS_KEY" \
    -H "x-amz-security-token: $AWS_SESSION_TOKEN" \
    -H "anthropic-workspace-id: $ANTHROPIC_AWS_WORKSPACE_ID"
```

### Example (Google Cloud, Anthropic managed)

```bash
curl https://claude.googleapis.com/v1/projects/$ANTHROPIC_GOOGLE_CLOUD_PROJECT/locations/global/workspaces/$ANTHROPIC_GOOGLE_CLOUD_WORKSPACE_ID/invoke/v1/memory_stores/$MEMORY_STORE_ID/memory_versions \
    -H 'anthropic-version: 2026-10-21' \
    -H 'anthropic-beta: agent-memory-2026-07-22' \
    -H "Authorization: Bearer $(gcloud auth application-default print-access-token)"
```

## Retrieve a Memory Version

**GET** `/v1/memory_stores/{memory_store_id}/memory_versions/{memory_version_id}`

Retrieves a single memory version by its ID.

### Path parameters

- `memory_store_id: string`

  The ID of the memory store that holds the version (`memstore_...`).

- `memory_version_id: string`

  The ID of the memory version to retrieve (`memver_...`).

### Query parameters

- `view: optional BetaManagedAgentsMemoryView`

  Whether a `memory` or `memory_version` in the response includes its `content`. Defaults to `full` on retrieve operations and to `basic` on list, create, and update operations.

  With `full`, list operations return at most 20 items per page.

  - `"basic"`

    Return the object with `content` set to `null`. The `content_size_bytes` and `content_sha256` fields remain populated (except on deleted or redacted versions), so sync clients can diff without fetching content.

  - `"full"`

    Return the object with `content` populated. On list endpoints, `view=full` caps `limit` at 20.
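
The `basic` view is enough to check whether a local copy matches a version: compare `content_sha256` with the digest of the local file. A minimal sketch, assuming `sha256sum` is available and the local file holds exactly the UTF-8 bytes of `content`; the helper name `version_matches_file` and its exit codes are hypothetical.

```bash
# Hypothetical helper. Usage: version_matches_file STORE_ID VERSION_ID FILE
# Exit status: 0 = same content, 1 = different, 2 = no digest to compare.
version_matches_file() {
  local remote_sha local_sha
  # view=basic returns the digest without downloading the content.
  remote_sha=$(curl -sSf -G \
    "https://api.anthropic.com/v1/memory_stores/$1/memory_versions/$2" \
    --data-urlencode 'view=basic' \
    -H 'anthropic-version: 2026-10-21' \
    -H 'anthropic-beta: agent-memory-2026-07-22' \
    -H "Authorization: Bearer $ANTHROPIC_API_KEY" |
    sed -n 's/.*"content_sha256"[[:space:]]*:[[:space:]]*"\([0-9a-f]\{64\}\)".*/\1/p')
  # Empty when the version is deleted or redacted, or the request failed.
  [ -n "$remote_sha" ] || return 2
  # Assumption: FILE contains exactly the bytes of the memory's content.
  local_sha=$(sha256sum < "$3" | cut -d' ' -f1)
  [ "$remote_sha" = "$local_sha" ]
}
```

A sync client would fetch with `view=full` only when the digests differ.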

### Headers

- `"anthropic-version": optional string`

  The version of the Claude API you want to use.

  Read more about [versioning and our version history](https://platform.claude.com/docs/en/api/versioning?sdk=http).

- `"anthropic-beta": optional array of AnthropicBeta`

  This endpoint is in beta: requests must send `agent-memory-2026-07-22` or `managed-agents-2026-04-01` in this header.

  - `string`

  - `"computer-use-2024-10-22"`

  - `"computer-use-2025-01-24"`

  - `"output-128k-2025-02-19"`

  - `"mcp-client-2025-04-04"`

  - `"mcp-client-2025-11-20"`

  - `"dev-full-thinking-2025-05-14"`

  - `"interleaved-thinking-2025-05-14"`

  - `"code-execution-2025-05-22"`

  - `"context-1m-2025-08-07"`

  - `"context-management-2025-06-27"`

  - `"model-context-window-exceeded-2025-08-26"`

  - `"fast-mode-2026-02-01"`

  - `"output-300k-2026-03-24"`

  - `"user-profiles-2026-03-24"`

  - `"user-profiles-2026-08-18"`

  - `"user-profiles-2026-09-04"`

  - `"advisor-tool-2026-03-01"`

  - `"managed-agents-2026-04-01"`

  - `"dreaming-2026-04-21"`

  - `"thinking-token-count-2026-05-13"`

  - `"server-side-fallback-2026-06-01"`

  - `"server-side-fallback-2026-07-01"`

  - `"fallback-credit-2026-06-01"`

  - `"fallback-credit-2026-07-01"`

  - `"agent-memory-2026-07-22"`

  - `"mid-conversation-tool-changes-2026-07-01"`

  - `"compact-2026-01-12"`

  - `"computer-use-2025-11-24"`

  - `"mcp-tunnels-2026-06-22"`

  - `"structured-outputs-2025-11-13"`

  - `"task-budgets-2026-03-13"`

  - `"thinking-display-updates-2026-08-18"`

  - `"mid-conversation-output-config-2026-07-01"`

  - `"thinking-binding-controls-2026-08-01"`

  - `"mid-conversation-system-clear-at-2026-08-21"`

  - `"compact-2026-09-04"`

  - `"inline-tools-2026-09-15"`

  - `"mcp-client-2026-09-15"`

  - `"ce-plugins-2026-09-01"`

  - `"spend-limit-reads-2026-09-26"`

  - `"telemetry-destinations-2026-08-11"`

  - `"webhooks-2026-10-07"`

  - `"admin-user-sign-out-2026-10-08"`

  - `"message-threads-2026-08-12"`

  - `"analytics-usage-cost-2026-08-24"`

  - `"experimental-claude-tag-2026-10-21"`

  - `"admin-ip-allowlist-2026-10-22"`

  - `"ce-claude-code-managed-settings-2026-10-06"`

  - `"ce-connectors-2026-09-16"`

  - `"ce-project-tags-2026-10-09"`

  - `"efs-2026-10-01"`

  - `"google-managed-data-controls-2026-09-01"`

  - `"mcp-client-2026-11-21"`

  - `"platform-efs-attestation-2026-11-05"`

  - `"resumption-2026-10-08"`

  - `"thinking-display-titles-2026-12-01"`

  - `"user-profiles-billing-2026-10-01"`

- `"anthropic-workspace-id": optional string`

  Optional header to select the Workspace for this request. The value is a Workspace ID (for example, `wrkspc_011CZkZaBF1tNoB5wlCeusgy`).

  Only needed for credentials that can act on more than one Workspace. A credential that belongs to a specific Workspace may omit it; if sent, it must match that Workspace.

### Returns

- `BetaManagedAgentsMemoryVersion object`

  One entry in a memory's history, recording a single change and who made it.

  Every change to a memory adds one version. Once a version is written, only redaction can change it. Versions belong to the memory store and persist after the memory is deleted. Each version is retained for at least the version retention period after it was written, unless the store itself is deleted.

  Retrieving a redacted version succeeds, with `content`, `path`, `content_size_bytes`, and `content_sha256` set to `null`. Check `redacted_at` to find out whether a version was redacted.

  See the [memory guide](https://platform.claude.com/docs/en/managed-agents/memory?sdk=http#audit-memory-changes) to learn more about memory versions.

  - `type: "memory_version"`

  - `id: string`

    Unique identifier for this version (a `memver_...` value).

  - `created_at: string`

    When this version was written, in RFC 3339 format.

    format: date-time

  - `memory_id: string`

    The ID of the memory that this version belongs to (`mem_...`).

    The ID stays valid after the memory is deleted. Pass it as `memory_id` to [List Memory Versions](https://platform.claude.com/docs/en/api/beta/memory_stores/memory_versions/list?sdk=http) to get the memory's retained versions, including its `deleted` version while the lineage is retained.

  - `memory_store_id: string`

    ID of the memory store this version belongs to (a `memstore_...` value).

  - `operation: BetaManagedAgentsMemoryVersionOperation`

    The kind of mutation this version records: `created`, `modified`, or `deleted`.

    - `"created"`

      The memory was created. This is the first version in the memory's lineage.

    - `"modified"`

      The memory's `content`, `path`, or both were changed via update. Writes the agent makes through the filesystem mount also appear as `modified`.

    - `"deleted"`

      The memory was deleted. The `content`, `content_size_bytes`, and `content_sha256` fields are `null` on this version. The preceding version, while it is retained, records the deleted content's size and hash.

  - `content: optional string or null`

    The memory's UTF-8 text content as of this version. `null` when `view=basic`, when `operation` is `deleted`, or when `redacted_at` is set.

  - `content_sha256: optional string or null`

    Lowercase hex SHA-256 digest of `content` as of this version (64 characters). `null` when `redacted_at` is set or `operation` is `deleted`. Populated regardless of `view` otherwise.

  - `content_size_bytes: optional number or null`

    Size of `content` in bytes as of this version. `null` when `redacted_at` is set or `operation` is `deleted`. Populated regardless of `view` otherwise.

    format: int32

  - `created_by: optional BetaManagedAgentsActor`

    Who made this change to the memory, or `null` if the author wasn't recorded.

    Redacting the version doesn't change this field. A `session_actor` here is an agent that wrote through the store's mounted filesystem at `/mnt/memory/`. The version doesn't record the API key that created that session, so `created_by` identifies who made the change, not who is ultimately responsible for it.

    You can [retrieve the session](https://platform.claude.com/docs/en/api/beta/sessions/retrieve?sdk=http) to learn more about where the change came from.

    - `BetaManagedAgentsSessionActor object`

      An agent acting during a session, for example through the session's mounted filesystem. It names the session itself, not the user or API key that started the session.

      - `type: "session_actor"`

      - `session_id: string`

        ID of the session (a `sesn_...` value). Look up the session via [Retrieve a session](https://platform.claude.com/docs/en/api/beta/sessions/retrieve?sdk=http) for further provenance.

        minLength: 1

    - `BetaManagedAgentsAPIActor object`

      A direct caller of the public API, identified by the API key that authenticated the request.

      - `type: "api_actor"`

      - `api_key_id: string`

        ID of the API key (an `apikey_...` value). This identifies the key, not the secret.

        minLength: 1

    - `BetaManagedAgentsUserActor object`

      A human user, for example acting through the Anthropic Console.

      - `type: "user_actor"`

      - `user_id: string`

        ID of the user (a `user_...` value).

        minLength: 1

    - `BetaManagedAgentsServiceAccountActor object`

      A workload authenticated as a service account, for example via Workload Identity Federation.

      - `type: "service_account_actor"`

      - `service_account_id: string`

        ID of the service account (a `svac_...` value).

        minLength: 1

  - `path: optional string or null`

    The memory's path at the time of this write. `null` if and only if `redacted_at` is set.

  - `redacted_at: optional string or null`

    When the version was redacted, in RFC 3339 format, or `null` if it hasn't been redacted.

    When set, `content`, `path`, `content_size_bytes`, and `content_sha256` are `null`.

    See the [memory guide](https://platform.claude.com/docs/en/managed-agents/memory?sdk=http#redact-a-version) to learn more about redaction.

    format: date-time

  - `redacted_by: optional BetaManagedAgentsActor`

    Who redacted this version, or `null` if it has not been redacted. In practice, this is always an `api_actor`, `user_actor`, or `service_account_actor`, because agents cannot redact versions.
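
A `null` `content` has three possible causes: redaction, deletion, or the `basic` view. The sketch below shows one way to tell them apart from `redacted_at`, `operation`, and the requested `view`. The function name `null_content_reason`, its output labels, and the order of the checks are assumptions for illustration.

```bash
# Hypothetical helper: explain why `content` is null on a version.
# Usage: null_content_reason REDACTED_AT OPERATION VIEW
null_content_reason() {
  local redacted_at="$1" operation="$2" view="$3"
  if [ -n "$redacted_at" ] && [ "$redacted_at" != "null" ]; then
    echo "redacted"     # content is null in every view
  elif [ "$operation" = "deleted" ]; then
    echo "deleted"      # this version has no content; check the preceding one
  elif [ "$view" = "basic" ]; then
    echo "basic-view"   # request again with view=full to get the content
  else
    echo "none"         # content should be populated
  fi
}

null_content_reason null deleted full   # prints "deleted"
```

Checking `view` last matters because only the `basic-view` case is fixed by retrying with `view=full`.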

### Example

```bash
curl https://api.anthropic.com/v1/memory_stores/$MEMORY_STORE_ID/memory_versions/$MEMORY_VERSION_ID \
    -H 'anthropic-version: 2026-10-21' \
    -H 'anthropic-beta: agent-memory-2026-07-22' \
    -H "Authorization: Bearer $ANTHROPIC_API_KEY"
```

#### Response (200)

```json
{
  "id": "id",
  "created_at": "2019-12-27T18:11:19.117Z",
  "memory_id": "memory_id",
  "memory_store_id": "memory_store_id",
  "operation": "created",
  "type": "memory_version",
  "content": "content",
  "content_sha256": "content_sha256",
  "content_size_bytes": 0,
  "created_by": {
    "session_id": "x",
    "type": "session_actor"
  },
  "path": "path",
  "redacted_at": "2019-12-27T18:11:19.117Z",
  "redacted_by": {
    "session_id": "x",
    "type": "session_actor"
  }
}
```
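
The `created_by` actor on a retrieved version can be turned into a filter for List Memory Versions, to find other changes by the same author. A minimal sketch; the helper name `actor_filter` is hypothetical. The list endpoint documents no filter for `user_actor`, so that case is treated as unsupported here.

```bash
# Hypothetical helper: map a created_by actor to a list query parameter.
# Usage: actor_filter ACTOR_TYPE ACTOR_ID
actor_filter() {
  case "$1" in
    session_actor)         printf 'session_id=%s\n' "$2" ;;
    api_actor)             printf 'api_key_id=%s\n' "$2" ;;
    service_account_actor) printf 'service_account_id=%s\n' "$2" ;;
    *)
      # Includes user_actor, which has no documented list filter.
      echo "no list filter for actor type: $1" >&2
      return 1
      ;;
  esac
}

actor_filter session_actor sesn_011CZkZAtmR3yMPDzynEDxu7
# prints "session_id=sesn_011CZkZAtmR3yMPDzynEDxu7"
```

The output can be passed to `curl -G` with `--data-urlencode` on a list request.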

### Example (Claude Platform on AWS)

```bash
curl https://aws-external-anthropic.$AWS_REGION.api.aws/v1/memory_stores/$MEMORY_STORE_ID/memory_versions/$MEMORY_VERSION_ID \
    -H 'anthropic-version: 2026-10-21' \
    -H 'anthropic-beta: agent-memory-2026-07-22' \
    --aws-sigv4 "aws:amz:$AWS_REGION:aws-external-anthropic" \
    --user "$AWS_ACCESS_KEY_ID:$AWS_SECRET_ACCESS_KEY" \
    -H "x-amz-security-token: $AWS_SESSION_TOKEN" \
    -H "anthropic-workspace-id: $ANTHROPIC_AWS_WORKSPACE_ID"
```

### Example (Google Cloud, Anthropic managed)

```bash
curl https://claude.googleapis.com/v1/projects/$ANTHROPIC_GOOGLE_CLOUD_PROJECT/locations/global/workspaces/$ANTHROPIC_GOOGLE_CLOUD_WORKSPACE_ID/invoke/v1/memory_stores/$MEMORY_STORE_ID/memory_versions/$MEMORY_VERSION_ID \
    -H 'anthropic-version: 2026-10-21' \
    -H 'anthropic-beta: agent-memory-2026-07-22' \
    -H "Authorization: Bearer $(gcloud auth application-default print-access-token)"
```

## Redact a Memory Version

**POST** `/v1/memory_stores/{memory_store_id}/memory_versions/{memory_version_id}/redact`

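Redacts a memory version. After redaction, the version's `content`, `path`, `content_size_bytes`, and `content_sha256` are `null`, and `created_by` is unchanged.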

### Path parameters

- `memory_store_id: string`

  The ID of the memory store that holds the version (`memstore_...`).

- `memory_version_id: string`

  The ID of the memory version to redact (`memver_...`).

### Headers

- `"anthropic-version": optional string`

  The version of the Claude API you want to use.

  Read more about [versioning and our version history](https://platform.claude.com/docs/en/api/versioning?sdk=http).

- `"anthropic-beta": optional array of AnthropicBeta`

  This endpoint is in beta: requests must send `agent-memory-2026-07-22` or `managed-agents-2026-04-01` in this header.

  - `string`

  - `"computer-use-2024-10-22"`

  - `"computer-use-2025-01-24"`

  - `"output-128k-2025-02-19"`

  - `"mcp-client-2025-04-04"`

  - `"mcp-client-2025-11-20"`

  - `"dev-full-thinking-2025-05-14"`

  - `"interleaved-thinking-2025-05-14"`

  - `"code-execution-2025-05-22"`

  - `"context-1m-2025-08-07"`

  - `"context-management-2025-06-27"`

  - `"model-context-window-exceeded-2025-08-26"`

  - `"fast-mode-2026-02-01"`

  - `"output-300k-2026-03-24"`

  - `"user-profiles-2026-03-24"`

  - `"user-profiles-2026-08-18"`

  - `"user-profiles-2026-09-04"`

  - `"advisor-tool-2026-03-01"`

  - `"managed-agents-2026-04-01"`

  - `"dreaming-2026-04-21"`

  - `"thinking-token-count-2026-05-13"`

  - `"server-side-fallback-2026-06-01"`

  - `"server-side-fallback-2026-07-01"`

  - `"fallback-credit-2026-06-01"`

  - `"fallback-credit-2026-07-01"`

  - `"agent-memory-2026-07-22"`

  - `"mid-conversation-tool-changes-2026-07-01"`

  - `"compact-2026-01-12"`

  - `"computer-use-2025-11-24"`

  - `"mcp-tunnels-2026-06-22"`

  - `"structured-outputs-2025-11-13"`

  - `"task-budgets-2026-03-13"`

  - `"thinking-display-updates-2026-08-18"`

  - `"mid-conversation-output-config-2026-07-01"`

  - `"thinking-binding-controls-2026-08-01"`

  - `"mid-conversation-system-clear-at-2026-08-21"`

  - `"compact-2026-09-04"`

  - `"inline-tools-2026-09-15"`

  - `"mcp-client-2026-09-15"`

  - `"ce-plugins-2026-09-01"`

  - `"spend-limit-reads-2026-09-26"`

  - `"telemetry-destinations-2026-08-11"`

  - `"webhooks-2026-10-07"`

  - `"admin-user-sign-out-2026-10-08"`

  - `"message-threads-2026-08-12"`

  - `"analytics-usage-cost-2026-08-24"`

  - `"experimental-claude-tag-2026-10-21"`

  - `"admin-ip-allowlist-2026-10-22"`

  - `"ce-claude-code-managed-settings-2026-10-06"`

  - `"ce-connectors-2026-09-16"`

  - `"ce-project-tags-2026-10-09"`

  - `"efs-2026-10-01"`

  - `"google-managed-data-controls-2026-09-01"`

  - `"mcp-client-2026-11-21"`

  - `"platform-efs-attestation-2026-11-05"`

  - `"resumption-2026-10-08"`

  - `"thinking-display-titles-2026-12-01"`

  - `"user-profiles-billing-2026-10-01"`

- `"anthropic-workspace-id": optional string`

  Optional header to select the Workspace for this request. The value is a Workspace ID (for example, `wrkspc_011CZkZaBF1tNoB5wlCeusgy`).

  Only needed for credentials that can act on more than one Workspace. A credential that belongs to a specific Workspace may omit it; if sent, it must match that Workspace.

### Returns

- `BetaManagedAgentsMemoryVersion object`

  One entry in a memory's history, recording a single change and who made it.

  Every change to a memory adds one version. Once a version is written, only redaction can change it. Versions belong to the memory store and persist after the memory is deleted. Each version is retained for at least the version retention period after it was written, unless the store itself is deleted.

  Retrieving a redacted version succeeds, with `content`, `path`, `content_size_bytes`, and `content_sha256` set to `null`. Check `redacted_at` to find out whether a version was redacted.

  See the [memory guide](https://platform.claude.com/docs/en/managed-agents/memory?sdk=http#audit-memory-changes) to learn more about memory versions.

  - `type: "memory_version"`

  - `id: string`

    Unique identifier for this version (a `memver_...` value).

  - `created_at: string`

    When this version was written, in RFC 3339 format.

    format: date-time

  - `memory_id: string`

    The ID of the memory that this version belongs to (`mem_...`).

    The ID stays valid after the memory is deleted. Pass it as `memory_id` to [List Memory Versions](https://platform.claude.com/docs/en/api/beta/memory_stores/memory_versions/list?sdk=http) to get the memory's retained versions, including its `deleted` version while the lineage is retained.

  - `memory_store_id: string`

    ID of the memory store this version belongs to (a `memstore_...` value).

  - `operation: BetaManagedAgentsMemoryVersionOperation`

    The kind of mutation this version records: `created`, `modified`, or `deleted`.

    - `"created"`

      The memory was created. This is the first version in the memory's lineage.

    - `"modified"`

      The memory's `content`, `path`, or both were changed via update. Writes the agent makes through the filesystem mount also appear as `modified`.

    - `"deleted"`

      The memory was deleted. The `content`, `content_size_bytes`, and `content_sha256` fields are `null` on this version. The preceding version, while it is retained, records the deleted content's size and hash.

  - `content: optional string or null`

    The memory's UTF-8 text content as of this version. `null` when `view=basic`, when `operation` is `deleted`, or when `redacted_at` is set.

  - `content_sha256: optional string or null`

    Lowercase hex SHA-256 digest of `content` as of this version (64 characters). `null` when `redacted_at` is set or `operation` is `deleted`. Populated regardless of `view` otherwise.

  - `content_size_bytes: optional number or null`

    Size of `content` in bytes as of this version. `null` when `redacted_at` is set or `operation` is `deleted`. Populated regardless of `view` otherwise.

    format: int32

  - `created_by: optional BetaManagedAgentsActor`

    Who made this change to the memory, or `null` if the author wasn't recorded.

    Redacting the version doesn't change this field. A `session_actor` here is an agent that wrote through the store's mounted filesystem at `/mnt/memory/`. The version doesn't record the API key that created that session, so `created_by` identifies who made the change, not who is ultimately responsible for it.

    You can [retrieve the session](https://platform.claude.com/docs/en/api/beta/sessions/retrieve?sdk=http) to learn more about where the change came from.

    - `BetaManagedAgentsSessionActor object`

      An agent acting during a session, for example through the session's mounted filesystem. It names the session itself, not the user or API key that started the session.

      - `type: "session_actor"`

      - `session_id: string`

        ID of the session (a `sesn_...` value). Look up the session via [Retrieve a session](https://platform.claude.com/docs/en/api/beta/sessions/retrieve?sdk=http) for further provenance.

        minLength: 1

    - `BetaManagedAgentsAPIActor object`

      A direct caller of the public API, identified by the API key that authenticated the request.

      - `type: "api_actor"`

      - `api_key_id: string`

        ID of the API key (an `apikey_...` value). This identifies the key, not the secret.

        minLength: 1

    - `BetaManagedAgentsUserActor object`

      A human user, for example acting through the Anthropic Console.

      - `type: "user_actor"`

      - `user_id: string`

        ID of the user (a `user_...` value).

        minLength: 1

    - `BetaManagedAgentsServiceAccountActor object`

      A workload authenticated as a service account, for example via Workload Identity Federation.

      - `type: "service_account_actor"`

      - `service_account_id: string`

        ID of the service account (a `svac_...` value).

        minLength: 1

  - `path: optional string or null`

    The memory's path at the time of this write. `null` if and only if `redacted_at` is set.

  - `redacted_at: optional string or null`

    When the version was redacted, in RFC 3339 format, or `null` if it hasn't been redacted.

    When set, `content`, `path`, `content_size_bytes`, and `content_sha256` are `null`.

    See the [memory guide](https://platform.claude.com/docs/en/managed-agents/memory?sdk=http#redact-a-version) to learn more about redaction.

    format: date-time

  - `redacted_by: optional BetaManagedAgentsActor`

    Who redacted this version, or `null` if it hasn't been redacted. In practice, this is always an `api_actor`, `user_actor`, or `service_account_actor`, because agents can't redact versions.
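
A `null` `content` doesn't by itself mean that a version was redacted, because `deleted` versions and `view=basic` responses also leave it empty. A minimal sketch of telling the three cases apart, assuming the field values have already been extracted from the JSON. The helper name `null_content_reason` is hypothetical.

```bash
# Hypothetical helper: explain why a version's `content` is null.
# $1 = redacted_at ("null" or empty when unset), $2 = operation.
null_content_reason() {
  local redacted_at=$1 operation=$2
  if [ -n "$redacted_at" ] && [ "$redacted_at" != "null" ]; then
    echo "redacted"    # redacted_at takes priority over everything else
  elif [ "$operation" = "deleted" ]; then
    echo "deleted"     # deleted versions carry no content
  else
    echo "view=basic"  # the remaining documented cause
  fi
}

null_content_reason "2019-12-27T18:11:19.117Z" "modified"  # prints "redacted"
null_content_reason "null" "deleted"                       # prints "deleted"
```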

### Example

```bash
curl https://api.anthropic.com/v1/memory_stores/$MEMORY_STORE_ID/memory_versions/$MEMORY_VERSION_ID/redact \
    -X POST \
    -H 'Content-Length: 0' \
    -H 'anthropic-version: 2026-10-21' \
    -H 'anthropic-beta: agent-memory-2026-07-22' \
    -H "Authorization: Bearer $ANTHROPIC_API_KEY"
```

#### Response (200)

```json
{
  "id": "id",
  "created_at": "2019-12-27T18:11:19.117Z",
  "memory_id": "memory_id",
  "memory_store_id": "memory_store_id",
  "operation": "created",
  "type": "memory_version",
  "content": "content",
  "content_sha256": "content_sha256",
  "content_size_bytes": 0,
  "created_by": {
    "session_id": "x",
    "type": "session_actor"
  },
  "path": "path",
  "redacted_at": "2019-12-27T18:11:19.117Z",
  "redacted_by": {
    "session_id": "x",
    "type": "session_actor"
  }
}
```
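
A script can confirm that a redaction took effect by checking the response against the documented rule: `redacted_at` is set and the four content fields are `null`. A minimal sketch, assuming `jq` is installed. The helper name `is_fully_redacted` is hypothetical.

```bash
# Hypothetical helper: reads one memory version as JSON on stdin.
# Assumes jq is available. Exits 0 only when redacted_at is set and
# content, path, content_size_bytes, and content_sha256 are all null.
is_fully_redacted() {
  jq -e '
    .redacted_at != null
    and ([.content, .path, .content_size_bytes, .content_sha256] | all(. == null))
  ' > /dev/null
}
```

Pipe the output of the redact request into `is_fully_redacted` and branch on its exit status. `jq` reads a missing key as `null`, so omitted optional fields pass the same check.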

### Example (Claude Platform on AWS)

```bash
curl https://aws-external-anthropic.$AWS_REGION.api.aws/v1/memory_stores/$MEMORY_STORE_ID/memory_versions/$MEMORY_VERSION_ID/redact \
    -X POST \
    -H 'anthropic-version: 2026-10-21' \
    -H 'anthropic-beta: agent-memory-2026-07-22' \
    --aws-sigv4 "aws:amz:$AWS_REGION:aws-external-anthropic" \
    --user "$AWS_ACCESS_KEY_ID:$AWS_SECRET_ACCESS_KEY" \
    -H "x-amz-security-token: $AWS_SESSION_TOKEN" \
    -H "anthropic-workspace-id: $ANTHROPIC_AWS_WORKSPACE_ID"
```

### Example (Google Cloud, Anthropic managed)

```bash
curl https://claude.googleapis.com/v1/projects/$ANTHROPIC_GOOGLE_CLOUD_PROJECT/locations/global/workspaces/$ANTHROPIC_GOOGLE_CLOUD_WORKSPACE_ID/invoke/v1/memory_stores/$MEMORY_STORE_ID/memory_versions/$MEMORY_VERSION_ID/redact \
    -X POST \
    -H 'Content-Length: 0' \
    -H 'anthropic-version: 2026-10-21' \
    -H 'anthropic-beta: agent-memory-2026-07-22' \
    -H "Authorization: Bearer $(gcloud auth application-default print-access-token)"
```

## Domain types

### Beta Managed Agents Actor

- `BetaManagedAgentsActor = BetaManagedAgentsSessionActor or BetaManagedAgentsAPIActor or BetaManagedAgentsUserActor or BetaManagedAgentsServiceAccountActor`

  Identifies who performed an operation. Recorded when the operation happens and not updated afterwards, so the ID may refer to a user, service account, API key, or session that has since been deleted.

  - `BetaManagedAgentsSessionActor object`

    An agent acting during a session, for example through the session's mounted filesystem. It names the session itself, not the user or API key that started the session.

    - `type: "session_actor"`

    - `session_id: string`

      ID of the session (a `sesn_...` value). Look up the session via [Retrieve a session](https://platform.claude.com/docs/en/api/beta/sessions/retrieve?sdk=http) for further provenance.

      minLength: 1

  - `BetaManagedAgentsAPIActor object`

    A direct caller of the public API, identified by the API key that authenticated the request.

    - `type: "api_actor"`

    - `api_key_id: string`

      ID of the API key (an `apikey_...` value). This identifies the key, not the secret.

      minLength: 1

  - `BetaManagedAgentsUserActor object`

    A human user, for example acting through the Anthropic Console.

    - `type: "user_actor"`

    - `user_id: string`

      ID of the user (a `user_...` value).

      minLength: 1

  - `BetaManagedAgentsServiceAccountActor object`

    A workload authenticated as a service account, for example via Workload Identity Federation.

    - `type: "service_account_actor"`

    - `service_account_id: string`

      ID of the service account (a `svac_...` value).

      minLength: 1
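
Each variant above keeps its ID in a different field, so a client branches on `type` first. A minimal sketch of that mapping. The helper name `actor_id_field` and the handling of unknown types are assumptions for illustration.

```bash
# Hypothetical helper: map an actor's `type` to the field that holds its ID.
actor_id_field() {
  case "$1" in
    session_actor)         echo "session_id" ;;
    api_actor)             echo "api_key_id" ;;
    user_actor)            echo "user_id" ;;
    service_account_actor) echo "service_account_id" ;;
    *)
      # Assumption: treat any other value as an error instead of guessing.
      echo "unrecognized actor type: $1" >&2
      return 1
      ;;
  esac
}

actor_id_field api_actor  # prints "api_key_id"
```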

### Beta Managed Agents API Actor

- `BetaManagedAgentsAPIActor object`

  A direct caller of the public API, identified by the API key that authenticated the request.

  - `type: "api_actor"`

  - `api_key_id: string`

    ID of the API key (an `apikey_...` value). This identifies the key, not the secret.

    minLength: 1
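
The same ID can be passed as the `api_key_id` query parameter of List Memory Versions to find other versions written with that key. A minimal sketch, using the same headers as the list example on this page. The helper name `list_versions_by_key` is hypothetical.

```bash
# Hypothetical helper: list the first page of versions written with one API key.
# $1 = memory store ID (memstore_...), $2 = API key ID (apikey_...).
list_versions_by_key() {
  local store_id=$1 key_id=$2
  # -G sends the --data-urlencode pair as a query string on a GET request.
  # The headers match the list example on this page.
  curl -sS -G "https://api.anthropic.com/v1/memory_stores/$store_id/memory_versions" \
      --data-urlencode "api_key_id=$key_id" \
      -H 'anthropic-version: 2026-10-21' \
      -H 'anthropic-beta: agent-memory-2026-07-22' \
      -H "Authorization: Bearer $ANTHROPIC_API_KEY"
}
```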

### Beta Managed Agents Memory Version

- `BetaManagedAgentsMemoryVersion object`

  One entry in a memory's history, recording a single change and who made it.

  Every change to a memory adds one version. Only redaction can change a version after that. Versions belong to the memory store and stay after the memory is deleted. Each version is retained for at least the version retention period after it was written, unless the store itself is deleted.

  Retrieving a redacted version succeeds, with `content`, `path`, `content_size_bytes`, and `content_sha256` set to `null`. Check `redacted_at` to find out whether a version was redacted.

  See the [memory guide](https://platform.claude.com/docs/en/managed-agents/memory?sdk=http#audit-memory-changes) to learn more about memory versions.

  - `type: "memory_version"`

  - `id: string`

    Unique identifier for this version (a `memver_...` value).

  - `created_at: string`

    When this version was written, in RFC 3339 format.

    format: date-time

  - `memory_id: string`

    The ID of the memory that this version belongs to (`mem_...`).

    The ID stays valid after the memory is deleted. Pass it as `memory_id` to [List Memory Versions](https://platform.claude.com/docs/en/api/beta/memory_stores/memory_versions/list?sdk=http) to get the memory's retained versions, including its `deleted` version while the lineage is retained.

  - `memory_store_id: string`

    ID of the memory store this version belongs to (a `memstore_...` value).

  - `operation: BetaManagedAgentsMemoryVersionOperation`

    The kind of mutation this version records: `created`, `modified`, or `deleted`.

    - `"created"`

      The memory was created. This is the first version in any memory's lineage.

    - `"modified"`

      An update changed the memory's `content`, `path`, or both. Writes that the agent makes through the filesystem mount also appear as `modified`.

    - `"deleted"`

      The memory was deleted. The `content`, `content_size_bytes`, and `content_sha256` fields are `null` on this version. The preceding version, while it is retained, records the deleted content's size and hash.

  - `content: optional string or null`

    The memory's UTF-8 text content as of this version. `null` when `view=basic`, when `operation` is `deleted`, or when `redacted_at` is set.

  - `content_sha256: optional string or null`

    Lowercase hex SHA-256 digest of `content` as of this version (64 characters). `null` when `redacted_at` is set or `operation` is `deleted`. Populated regardless of `view` otherwise.

  - `content_size_bytes: optional number or null`

    Size of `content` in bytes as of this version. `null` when `redacted_at` is set or `operation` is `deleted`. Populated regardless of `view` otherwise.

    format: int32

  - `created_by: optional BetaManagedAgentsActor`

    Who made this change to the memory, or `null` if the author wasn't recorded.

    Redacting the version doesn't change this field. A `session_actor` here is an agent that wrote through the store's mounted filesystem at `/mnt/memory/`. The version doesn't record the API key that created that session, so `created_by` identifies who made the change, not who is ultimately responsible for it.

    You can [retrieve the session](https://platform.claude.com/docs/en/api/beta/sessions/retrieve?sdk=http) to learn more about where the change came from.

    - `BetaManagedAgentsSessionActor object`

      An agent acting during a session, for example through the session's mounted filesystem. It names the session itself, not the user or API key that started the session.

      - `type: "session_actor"`

      - `session_id: string`

        ID of the session (a `sesn_...` value). Look up the session via [Retrieve a session](https://platform.claude.com/docs/en/api/beta/sessions/retrieve?sdk=http) for further provenance.

        minLength: 1

    - `BetaManagedAgentsAPIActor object`

      A direct caller of the public API, identified by the API key that authenticated the request.

      - `type: "api_actor"`

      - `api_key_id: string`

        ID of the API key (an `apikey_...` value). This identifies the key, not the secret.

        minLength: 1

    - `BetaManagedAgentsUserActor object`

      A human user, for example acting through the Anthropic Console.

      - `type: "user_actor"`

      - `user_id: string`

        ID of the user (a `user_...` value).

        minLength: 1

    - `BetaManagedAgentsServiceAccountActor object`

      A workload authenticated as a service account, for example via Workload Identity Federation.

      - `type: "service_account_actor"`

      - `service_account_id: string`

        ID of the service account (a `svac_...` value).

        minLength: 1

  - `path: optional string or null`

    The memory's path at the time of this write. `null` if and only if `redacted_at` is set.

  - `redacted_at: optional string or null`

    When the version was redacted, in RFC 3339 format, or `null` if it hasn't been redacted.

    When set, `content`, `path`, `content_size_bytes`, and `content_sha256` are `null`.

    See the [memory guide](https://platform.claude.com/docs/en/managed-agents/memory?sdk=http#redact-a-version) to learn more about redaction.

    format: date-time

  - `redacted_by: optional BetaManagedAgentsActor`

    Who redacted this version, or `null` if it hasn't been redacted. In practice, this is always an `api_actor`, `user_actor`, or `service_account_actor`, because agents can't redact versions.
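
Because `content_sha256` and `content_size_bytes` are populated regardless of `view`, they can be used to check whether a local copy matches a version without fetching `content`. A minimal sketch, assuming the digest covers the UTF-8 bytes of `content` and that `sha256sum` is installed. The helper name `matches_version` is hypothetical.

```bash
# Hypothetical helper: compare a local file with a version's size and digest.
# $1 = file, $2 = content_size_bytes, $3 = content_sha256.
# Assumption: the digest is computed over the UTF-8 bytes of `content`.
matches_version() {
  local file=$1 want_size=$2 want_sha=$3
  local size sha
  size=$(( $(wc -c < "$file") ))                 # byte count, whitespace stripped
  [ "$size" -eq "$want_size" ] || return 1       # cheap check first
  sha=$(sha256sum < "$file" | cut -d ' ' -f 1)   # lowercase hex digest
  [ "$sha" = "$want_sha" ]
}
```

The sketch reads from a file because shell command substitution strips trailing newlines, which would change both the size and the digest.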

### Beta Managed Agents Memory Version Operation

- `BetaManagedAgentsMemoryVersionOperation = "created" or "modified" or "deleted"`

  The kind of change that a memory version records.

  Every change to a memory adds one version. If you update a memory and nothing changes, the memory doesn't get a new version.

  - `"created"`

    The memory was created. This is the first version in any memory's lineage.

  - `"modified"`

    An update changed the memory's `content`, `path`, or both. Writes that the agent makes through the filesystem mount also appear as `modified`.

  - `"deleted"`

    The memory was deleted. The `content`, `content_size_bytes`, and `content_sha256` fields are `null` on this version. The preceding version, while it is retained, records the deleted content's size and hash.
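
Recovering the size and hash of deleted content means finding the version just before the `deleted` one. A minimal sketch, assuming `jq` is installed, the input is a list response filtered to one `memory_id`, its versions are in an array named `data`, and all `created_at` values share one format so that they sort as strings. The helper name `deleted_content_info` is hypothetical.

```bash
# Hypothetical helper: reads a list response for one memory on stdin.
# Assumptions: versions are in `data`; `created_at` strings sort chronologically.
# Prints null when there is no deletion or no earlier version in the input.
deleted_content_info() {
  jq -c '
    .data
    | sort_by(.created_at)
    | (map(.operation) | index("deleted")) as $i
    | if $i == null or $i == 0 then null
      else (.[$i - 1] | {content_size_bytes, content_sha256})
      end
  '
}
```

If the preceding version was itself redacted, both fields in the output are `null`.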

### Beta Managed Agents Service Account Actor

- `BetaManagedAgentsServiceAccountActor object`

  A workload authenticated as a service account, for example via Workload Identity Federation.

  - `type: "service_account_actor"`

  - `service_account_id: string`

    ID of the service account (a `svac_...` value).

    minLength: 1

### Beta Managed Agents Session Actor

- `BetaManagedAgentsSessionActor object`

  An agent acting during a session, for example through the session's mounted filesystem. It names the session itself, not the user or API key that started the session.

  - `type: "session_actor"`

  - `session_id: string`

    ID of the session (a `sesn_...` value). Look up the session via [Retrieve a session](https://platform.claude.com/docs/en/api/beta/sessions/retrieve?sdk=http) for further provenance.

    minLength: 1
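
Tracing agent writes starts with collecting the session IDs to look up. A minimal sketch, assuming `jq` is installed and the list response holds its versions in an array named `data`. The helper name `authoring_sessions` is hypothetical.

```bash
# Hypothetical helper: reads a list response on stdin and prints each distinct
# session ID that wrote a version, one per line, in sorted order.
# Assumption: versions are in `data`. A null `created_by` is skipped.
authoring_sessions() {
  jq -r '
    [.data[].created_by | select(.type == "session_actor") | .session_id]
    | unique[]
  '
}
```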

### Beta Managed Agents User Actor

- `BetaManagedAgentsUserActor object`

  A human user, for example acting through the Anthropic Console.

  - `type: "user_actor"`

  - `user_id: string`

    ID of the user (a `user_...` value).

    minLength: 1